# Orchestrate teams of Claude Code sessions
Source: https://code.claude.com/docs/en/agent-teams

Coordinate multiple Claude Code instances working together as a team, with inter-agent messaging and centralized management.

> [!WARNING]
>
> Agent teams are experimental and disabled by default. Enable them by setting `CLAUDE_CODE_EXPERIMENTAL_AGENT_TEAMS=1` in your [settings.json](/docs/en/settings) or environment. Agent teams have [known limitations](#limitations) around session resumption, task coordination, and shutdown behavior.

In an agent team, one session acts as the team lead: it coordinates work, assigns tasks, and synthesizes results. Teammates work independently, each in its own context window, and communicate directly with each other. You can also talk to any teammate directly without going through the lead.

Before you set up a team, check whether a lighter option does the job. [Subagents](/docs/en/sub-agents) work within a single session, and with [cross-session messaging](/docs/en/cross-session-messaging) Claude can pass findings between the sessions you run yourself.

## When to use agent teams

Agent teams are most effective for tasks where parallel exploration adds real value. See [use case examples](#use-case-examples) for full scenarios. The strongest use cases are:

* **Research and review**: multiple teammates can investigate different aspects of a problem simultaneously, then share and challenge each other's findings
* **New modules or features**: teammates can each own a separate piece without stepping on each other
* **Debugging with competing hypotheses**: teammates test different theories in parallel and converge on the answer faster
* **Cross-layer coordination**: changes that span frontend, backend, and tests, each owned by a different teammate

Agent teams add coordination overhead and use significantly more tokens than a single session. They work best when teammates can operate independently. For sequential tasks, same-file edits, or work with many dependencies, a single session or [subagents](/docs/en/sub-agents) are more effective.

### Compare with subagents

Both agent teams and [subagents](/docs/en/sub-agents) let you parallelize work, but they operate differently. For separate sessions that pass messages to each other without a team, see [cross-session messaging](/docs/en/cross-session-messaging).

![Diagram comparing subagent and agent team architectures. Subagents are spawned by the main agent, do work, and report results back. Agent teams coordinate through a shared task list, with teammates communicating directly with each other.](https://mintcdn.com/claude-code/nsvRFSDNfpSU5nT7/images/subagents-vs-agent-teams-light.png?fit=max\&auto=format\&n=nsvRFSDNfpSU5nT7\&q=85\&s=2f8db9b4f3705dd3ab931fbe2d96e42a)

Subagents report results back to the main agent. In agent teams, teammates communicate directly with each other.

| Aspect | Subagents | Agent teams |
| :- | :- | :- |
| **Context** | Own context window; results return to the caller | Own context window; fully independent |
| **Communication** | Return a result to the caller. Subagents that Claude [named](/docs/en/sub-agents#subagent-names) when it spawned them can also [message each other](/docs/en/sub-agents#what-loads-at-startup) | Teammates message each other directly |
| **Coordination** | Main agent manages all work | Self-coordination through messages, plus a shared task list for [agents that have the Task tools](/docs/en/tools-reference#task-tool-availability) |
| **Best for** | Focused tasks where only the result matters | Complex work requiring discussion and collaboration |
| **Token cost** | Lower: results summarized back to main context | Higher: each teammate is a separate Claude instance |

Use subagents when you need quick, focused workers that report back. Use agent teams when teammates need to share findings, challenge each other, and coordinate on their own.

## Enable agent teams

Agent teams are disabled by default. Enable them by setting the `CLAUDE_CODE_EXPERIMENTAL_AGENT_TEAMS` environment variable to `1`, either in your shell environment or through [settings.json](/docs/en/settings):

```json settings.json theme={null}
{
  "env": {
    "CLAUDE_CODE_EXPERIMENTAL_AGENT_TEAMS": "1"
  }
}
```
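If your settings file already has other keys, merge the variable in rather than overwriting the file. This is a minimal sketch, assuming the file holds a plain JSON object; `enable_agent_teams` is a hypothetical helper, and the demo writes to a temporary file instead of your real settings.

```python
import json
import tempfile
from pathlib import Path


def enable_agent_teams(path):
    """Hypothetical helper: set the variable and keep every other key."""
    # Assumption: the file is missing or contains a plain JSON object.
    settings = json.loads(path.read_text()) if path.exists() else {}
    settings.setdefault("env", {})["CLAUDE_CODE_EXPERIMENTAL_AGENT_TEAMS"] = "1"
    path.parent.mkdir(parents=True, exist_ok=True)
    path.write_text(json.dumps(settings, indent=2) + "\n")
    return settings


# Demo on a throwaway file that already contains another setting.
demo_path = Path(tempfile.mkdtemp()) / "settings.json"
demo_path.write_text('{"teammateMode": "auto"}')
merged = enable_agent_teams(demo_path)
```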

Enabling agent teams also changes ordinary delegation. Claude may [name a subagent](/docs/en/sub-agents#subagent-names) on its own, and while agent teams are enabled, a subagent that Claude names launches as a teammate, so teams can form even when you didn't ask for one. For more, see [How Claude starts agent teams](#how-claude-starts-agent-teams); to turn the behavior off, see [Claude spawns teammates instead of subagents](#claude-spawns-teammates-instead-of-subagents).

Spawning teammates also requires an interactive session. In [non-interactive mode](/docs/en/headless) with the `-p` flag, including Agent SDK sessions, Claude doesn't spawn teammates, and a subagent that Claude names runs as an ordinary [subagent](/docs/en/sub-agents) even with agent teams enabled.

## Start your first agent team

After enabling agent teams, describe the task and the teammates you want in natural language. Claude spawns them and coordinates work based on your prompt.

This example works well because the three roles are independent and can explore the problem without waiting on each other:

```text wrap theme={null}
I'm designing a CLI tool that helps developers track TODO comments across
their codebase. Spawn three teammates to explore this from different angles:
one on UX, one on technical architecture, one playing devil's advocate.
```

From there, Claude populates a [shared task list](/docs/en/interactive-mode#task-list) in a [session that has the Task tools](/docs/en/tools-reference#task-tool-availability), spawns teammates for each perspective, has them explore the problem, and synthesizes findings when finished.

Claude may sometimes use [subagents](/docs/en/sub-agents) instead of creating a team. Subagents appear in the same agent panel as teammates, so the panel alone doesn't confirm a team formed. If Claude spawned subagents instead, ask again and explicitly request an agent team.

The lead's terminal lists teammates in the agent panel below the prompt input. From the panel:

* **Up and down arrows**: select a teammate
* **Enter**: open the selected teammate's transcript and message it directly
* **Escape**: clear the selection. While you're viewing a teammate's transcript, Escape interrupts that teammate's current turn

An idle teammate's row stays in the panel while any teammate or subagent is still working, so you can select it to review its transcript or send it more work. Once every agent in the panel is idle, idle rows hide after 30 seconds and reappear on the teammate's next turn; the teammate stays running and addressable while hidden.

When more than three teammates are idle at once, the rows beyond the first three collapse into a single row that shows how many it holds, such as `2 idle agents` when five are idle. Select that row and press Enter to expand it, or press Escape to collapse it again. Working teammates and the teammate you're viewing keep their own rows.

If you want each teammate in its own split pane, see [Choose a display mode](#choose-a-display-mode).

## Control your agent team

Tell the lead what you want in natural language. It handles team coordination, task assignment, and delegation based on your instructions.

### Choose a display mode

Agent teams support two display modes:

* **In-process**: all teammates run inside your main terminal. Use the up and down arrow keys in the agent panel to select a teammate, then press Enter to view it and type to message it directly. Works in any terminal.
* **Split panes**: each teammate gets its own pane. You can see everyone's output at once and switch to a pane to interact directly. Requires tmux or iTerm2. On Windows, run Claude Code and tmux inside [WSL](/docs/en/setup#install-in-wsl).

> [!NOTE]
>
> `tmux` has known limitations on some operating systems and has traditionally worked best on macOS. Running `tmux -CC` in iTerm2 is the suggested entry point into `tmux`.
>
> If you use split panes and set usage tags with [`/tags`](/docs/en/commands), use tmux, including `tmux -CC` in iTerm2. Usage from teammates in iTerm2 panes without tmux isn't tagged.

With agent teams [enabled](#enable-agent-teams), follow these steps to give each teammate its own pane:

**1. Install tmux or set up iTerm2**

Split-pane mode requires either [tmux](https://github.com/tmux/tmux/wiki) or iTerm2 with the [`it2` CLI](https://github.com/mkusaka/it2). Set up the one you'll run Claude Code in:

* **tmux**: install through your system's package manager. See the [tmux wiki](https://github.com/tmux/tmux/wiki/Installing) for platform-specific instructions.
* **iTerm2**: install the [`it2` CLI](https://github.com/mkusaka/it2), then enable the Python API in **iTerm2 > Settings > General > Magic > Enable Python API**.

**2. Turn on split panes**

Teammates run in-process until you change the [`teammateMode`](/docs/en/settings-reference#teammatemode) setting.

Set it to `"auto"` in `~/.claude/settings.json`:

```json theme={null}
{
  "teammateMode": "auto"
}
```

With `"auto"`, teammates open in split panes when you run Claude Code inside tmux or iTerm2, and run in-process in other terminals.

**3. Start Claude Code and spawn teammates**

Run `claude` inside tmux or in iTerm2, then ask Claude to spawn teammates.

If a setup prompt for `it2` appears in iTerm2, select **Install it2 now** to open the panes in your iTerm2 window.

If you run Claude Code on macOS, Linux, or WSL outside tmux and iTerm2, or the panes don't open in your iTerm2 window, change the `teammateMode` setting again, then restart:

* **Outside tmux and iTerm2**: with tmux installed, set `teammateMode` to `"tmux"`. The panes open in a separate tmux session. To watch them, copy the command from the `View teammates` line at the Claude Code prompt and run that command in a second terminal.
* **Panes don't open in your iTerm2 window**: set `teammateMode` to `"iterm2"` to use iTerm2's own panes. Teammates then start only when you run Claude Code in iTerm2 with `it2` set up.
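The choice between `"auto"` and `"tmux"` can be sketched as a quick check of your terminal. `suggest_teammate_mode` is a hypothetical helper, and detecting the terminal through the `TMUX` and `TERM_PROGRAM` variables is an assumption of this sketch, not necessarily how Claude Code detects it.

```python
import os
import shutil


def suggest_teammate_mode(env, has_tmux):
    """Hypothetical helper: suggest a first teammateMode value for split panes."""
    # Assumption: TMUX marks a tmux session, TERM_PROGRAM identifies iTerm2.
    inside_tmux = "TMUX" in env
    inside_iterm2 = env.get("TERM_PROGRAM") == "iTerm.app"
    if inside_tmux or inside_iterm2:
        return "auto"  # panes open where you are running Claude Code
    if has_tmux:
        return "tmux"  # panes open in a separate tmux session
    return None  # split panes unavailable; leave the setting unchanged


print(suggest_teammate_mode(os.environ, shutil.which("tmux") is not None))
```

The sketch never suggests `"iterm2"`, because that value is a fallback for when `"auto"` fails to open panes in iTerm2.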

To set the mode for a single session, pass it as a flag:

```bash theme={null}
claude --teammate-mode auto
```

The `--teammate-mode` flag is experimental and doesn't appear in `claude --help`.

### Specify teammates and models

Claude decides the number of teammates to spawn based on your task, or you can specify exactly what you want:

```text wrap theme={null}
Spawn 4 teammates to refactor these modules in parallel. Use Sonnet for
each teammate.
```

Claude Code picks each teammate's model from the first of these that applies:

1. The model your spawn prompt names for that teammate.
2. For a teammate spawned from a [subagent definition](#use-subagent-definitions-for-teammates), the definition's `model`, where `inherit` selects the lead's model.
3. [`CLAUDE_CODE_SUBAGENT_MODEL`](/docs/en/model-config#environment-variables), when it's set to anything other than `inherit`.
4. The lead's current model.

If an installed [mod](/docs/en/plugins/mods/overview) sets a model in its [`agent.spawn`](/docs/en/plugins/mods/reference#subagents) hook, Claude Code uses that model in place of the first source.

If you set [`CLAUDE_CODE_SUBAGENT_MODEL_FORCE=1`](/docs/en/sub-agents#run-every-subagent-on-one-model), the first two sources don't apply. Claude Code picks every teammate's model from `CLAUDE_CODE_SUBAGENT_MODEL` when it's set to anything other than `inherit`, and from the lead's current model otherwise. Requires Claude Code v2.1.257 or later.
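The precedence rules above can be sketched as a single function. The function and parameter names are hypothetical, and the sketch leaves out a model set by a mod.

```python
def pick_model(lead, prompt=None, definition=None, env=None, force=False):
    """Hypothetical model of teammate model selection, not Claude Code's source."""
    if not force:
        # Source 1: the model the spawn prompt names.
        if prompt:
            return prompt
        # Source 2: the subagent definition, where "inherit" means the lead's model.
        if definition == "inherit":
            return lead
        if definition:
            return definition
    # Source 3: CLAUDE_CODE_SUBAGENT_MODEL, unless it is "inherit".
    if env and env != "inherit":
        return env
    # Source 4: the lead's current model.
    return lead


print(pick_model("opus", prompt="sonnet"))              # sonnet
print(pick_model("opus", prompt="sonnet", force=True))  # opus
```

Note that `inherit` in a definition stops the search at the lead's model, even when `CLAUDE_CODE_SUBAGENT_MODEL` names another one.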

> [!NOTE]
>
> `teammateDefaultModel` was removed in v2.1.234; Claude Code ignores a leftover value. Name the model in your prompt instead.

Claude Code checks the model it selects for a teammate against any [`availableModels`](/docs/en/model-config#restrict-model-selection) allowlist. When the allowlist blocks a value, Claude Code substitutes another model:

* **Family alias such as `opus`**: on the Anthropic API and Claude Platform on AWS, Claude Code runs the teammate on the newest version of that family the allowlist permits. On providers with provider-specific model IDs, this [substitution doesn't apply](/docs/en/model-config#restrict-model-selection), so a blocked alias falls back like any other blocked value.
* **Any other blocked value**: Claude Code runs the teammate on the lead's model instead. This includes a family alias on a provider where the substitution doesn't apply, and an alias whose family has no permitted version. If you set `CLAUDE_CODE_SUBAGENT_MODEL`, Claude Code tries that model first, under these same rules.
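A minimal sketch of this fallback order follows. The function name is made up for illustration. The sketch covers an allowlist of model IDs with `availableModelsMatch` set to `"exact"`, where an entry permits only the version it names, and it leaves out dated IDs. With the default `"prefix"` matching, an entry also permits any model ID that extends it with another segment.

```python
def apply_allowlist(selected, allowed, lead, env=None, substitution=True):
    """Sketch of the allowlist fallback for a teammate."""

    def resolve(value):
        if value in allowed:  # "exact" matching: an entry permits the version it names
            return value
        if substitution:
            # Blocked family alias: pick the newest permitted version of that family.
            family = [m for m in allowed if m.startswith(f"claude-{value}-")]
            if family:
                return max(family, key=lambda m: [int(p) for p in m.split("-")[2:]])
        return None

    # Try the selected model, then CLAUDE_CODE_SUBAGENT_MODEL, under the same rules.
    for candidate in (selected, env):
        if candidate and candidate != "inherit":
            resolved = resolve(candidate)
            if resolved:
                return resolved
    return lead


allowlist = ["claude-opus-4-7", "claude-opus-4-8", "claude-sonnet-4-6"]
print(apply_allowlist("opus", allowlist, "claude-sonnet-4-6"))                      # claude-opus-4-8
print(apply_allowlist("opus", allowlist, "claude-sonnet-4-6", substitution=False))  # claude-sonnet-4-6
```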

By default, a teammate on the lead's model inherits the lead's [effort level](/docs/en/model-config#adjust-effort-level). In split-pane mode this applies from v2.1.186; earlier versions did not pass the lead's session effort to split-pane teammates. For a teammate on another model, see [Effort level of subagents and teammates](/docs/en/model-config#effort-level-of-subagents-and-teammates).

### Have teammates plan before implementing

For complex or risky tasks, you can have teammates plan before implementing. A teammate that Claude spawns while the lead is in [plan mode](/docs/en/permission-modes#analyze-before-you-edit-with-plan-mode) also works in plan mode until its plan is ready.

Start the lead with the `--permission-mode plan` flag, then ask for the teammate:

```text wrap theme={null}
Spawn an architect teammate to refactor the authentication module.
```

When that teammate finishes planning, it sends a plan approval request to the lead. If you haven't changed that teammate's permission mode since it was spawned, Claude Code approves the plan as soon as the request arrives, without the lead reviewing it. Once approved, the teammate exits plan mode and begins implementation. Claude Code passes it the lead's current [permission mode](#permissions), or Manual if that's plan mode.

If you put a running in-process teammate in plan mode by pressing [`Shift+Tab`](/docs/en/permission-modes#switch-permission-modes) while viewing its session, the lead reviews that run's plan instead of Claude Code approving it. The lead approves it or sends it back for revision, and by default you aren't asked.

### Talk to teammates directly

Each teammate is a full, independent Claude Code session. You can message any teammate directly to give additional instructions, ask follow-up questions, or redirect its approach.

* **In-process mode**: use the up and down arrow keys in the agent panel to select a teammate, then press Enter to view its session and type to send it a message. Press `x` on a selected teammate to stop it. Press Ctrl+T to toggle the task list.
* **Split-pane mode**: switch to a teammate's pane to interact with its session directly.

While you're viewing an in-process teammate, plain text and [skills](/docs/en/skills) go to that teammate, and built-in commands go to the lead's session, with these safeguards:

* `/compact`, `/clear`, and `/rewind` act on the lead's conversation, so Claude Code asks you to confirm before running one of them from this view.
* `/model` and `/fast` set the lead's model and [fast mode](/docs/en/fast-mode#toggle-fast-mode-while-claude-is-working), so they don't run from this view.

### Assign and claim tasks

A shared task list coordinates work among [agents that have the Task tools](/docs/en/tools-reference#task-tool-availability). The lead creates tasks and teammates work through them. Tasks have three states: pending, in progress, and completed. A task can also depend on other tasks, and it shows as blocked in the task list until those tasks are completed. You or the lead can still assign a blocked task.

Agents [without the Task tools](/docs/en/tools-reference#task-tool-availability) coordinate through messages instead of the shared task list.

The lead can assign tasks explicitly, or teammates can self-claim:

* **Lead assigns**: tell the lead which task to give to which teammate
* **Self-claim**: after finishing a task, a teammate picks up the next unassigned, unblocked task on its own
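The self-claim rule can be sketched with an in-memory task list. The `Task` fields, helper names, task names, and creation-order scan are assumptions for illustration, not the on-disk format or the behavior of the Task tools.

```python
from dataclasses import dataclass, field
from typing import List, Optional


@dataclass
class Task:  # hypothetical shape
    name: str
    depends_on: List[str] = field(default_factory=list)
    status: str = "pending"  # pending, in progress, or completed
    owner: Optional[str] = None


def is_blocked(task, tasks):
    """A task is blocked until every dependency is completed."""
    return any(tasks[dep].status != "completed" for dep in task.depends_on)


def claim_next(teammate, tasks):
    """Claim the first unassigned, unblocked task (assumed creation order)."""
    for task in tasks.values():
        if task.status == "pending" and task.owner is None and not is_blocked(task, tasks):
            task.owner, task.status = teammate, "in progress"
            return task
    return None


tasks = {"schema": Task("schema"), "api": Task("api", depends_on=["schema"])}
first = claim_next("backend", tasks)    # claims "schema"
second = claim_next("frontend", tasks)  # None: "api" is still blocked
first.status = "completed"
third = claim_next("frontend", tasks)   # claims "api"
```

Because blocking is computed from dependency status, completing `schema` unblocks `api` with no separate step.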

### Shut down teammates

To gracefully end a teammate's session, refer to it by name. For example, with a teammate named `researcher`:

```text wrap theme={null}
Ask the researcher teammate to shut down
```

The lead sends a shutdown request. The teammate either approves it and exits gracefully, or rejects it with an explanation.

Claude Code removes the team config directory when the lead's session exits normally. See [Architecture](#architecture) for which directories are removed and which stay on disk.

### Enforce quality gates with hooks

Use [hooks](/docs/en/hooks) to enforce rules when teammates finish work or tasks are created or completed:

* [`TeammateIdle`](/docs/en/hooks#teammateidle): runs when a teammate is about to go idle. Exit with code 2 to send feedback and keep the teammate working.
* [`TaskCreated`](/docs/en/hooks#taskcreated): runs when a task is being created. Exit with code 2 to prevent creation and send feedback.
* [`TaskCompleted`](/docs/en/hooks#taskcompleted): runs when a task is being marked complete. Exit with code 2 to prevent completion and send feedback.
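As a minimal sketch, a `TaskCompleted` hook script could run a check and exit with code 2 when it fails. The `gate` helper is hypothetical, the check command is whatever you pass as arguments, and the sketch assumes the feedback is read from stderr; confirm the details in the [hooks](/docs/en/hooks) reference.

```python
import subprocess
import sys


def gate(command):
    """Hypothetical quality gate: return 2 to block, 0 to allow."""
    result = subprocess.run(command, capture_output=True, text=True)
    if result.returncode != 0:
        # Assumption: stderr carries the feedback. Send only the tail of the output.
        output = (result.stdout + result.stderr)[-2000:]
        print(f"Check failed, fix it before completing the task:\n{output}", file=sys.stderr)
        return 2
    return 0


# Run the check passed on the command line and exit with the gate's code.
if __name__ == "__main__" and len(sys.argv) > 1:
    sys.exit(gate(sys.argv[1:]))
```

Saved under a hypothetical name such as `gate.py`, the hook command might be `python3 gate.py npm test`.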

## How agent teams work

This section covers the architecture and mechanics behind agent teams. If you want to start using them, see [Control your agent team](#control-your-agent-team) above.

### How Claude starts agent teams

To start a team, ask Claude for teammates. Claude launches a teammate when it calls the [Agent tool](/docs/en/tools-reference) with a [`name`](/docs/en/sub-agents#subagent-names) while agent teams are enabled, unless the call is a [fork](/docs/en/sub-agents#fork-the-current-conversation) or passes `isolation` on the call itself. Claude Code doesn't ask you to confirm the launch.

Claude also names ordinary subagents on its own so it can message them later. Those calls follow the same rule, so teams can form even when you didn't ask for one. If you want subagents instead, [turn agent teams off](#claude-spawns-teammates-instead-of-subagents).
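Combined with the interactive-session requirement, the launch rule can be sketched as a predicate. The function and parameter names are hypothetical and only restate the conditions on this page.

```python
def launches_as_teammate(teams_enabled, interactive, name=None,
                         is_fork=False, isolation=None):
    """Hypothetical predicate for one Agent tool call."""
    if not (teams_enabled and interactive):
        return False  # feature off, or a -p / Agent SDK session
    if name is None:
        return False  # the rule applies only to named calls
    # Forks and calls that pass isolation don't become teammates.
    return not is_fork and isolation is None


print(launches_as_teammate(True, True, name="researcher"))   # True
print(launches_as_teammate(True, False, name="researcher"))  # False
```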

### Architecture

An agent team consists of:

| Component | Role |
| :- | :- |
| **Team lead** | The main Claude Code session that spawns teammates and coordinates work |
| **Teammates** | Separate Claude Code instances that each work on assigned tasks |
| **Task list** | Shared list of work items for [agents that have the Task tools](/docs/en/tools-reference#task-tool-availability) |
| **Mailbox** | Messaging system for communication between agents |

Each agent's mailbox is a JSON file at `~/.claude/teams/{team-name}/inboxes/{agent-name}.json`. Claude Code validates every entry when it reads a mailbox file. Entries that don't match the message format are reported as errors and removed from the file; the valid messages are still delivered.

Claude Code reports a message as sent only when the write to the recipient's mailbox file succeeds, whether the message is plain text or a structured protocol message such as a plan approval or shutdown request. When the write fails, for example because the disk is full or the mailbox directory isn't writable, the sending agent receives an error and nothing is sent. See [Failed to write to a teammate's inbox](/docs/en/errors#failed-to-write-to-a-teammate-inbox) for the error messages and recovery steps.

Claude Code manages task dependencies automatically: when a teammate completes a task that other tasks depend on, it unblocks the dependent tasks without any action from you.

Teams and tasks are stored locally under a session-derived name. The name is `session-` followed by the first eight characters of the session ID:

* **Team config**: `~/.claude/teams/{team-name}/config.json`. Claude Code removes the team config directory when the lead's session exits normally.
* **Task list**: `~/.claude/tasks/{team-name}/`. This directory stays on disk after the session ends. To change [how long Claude Code keeps it](/docs/en/claude-directory#cleaned-up-automatically), set [`cleanupPeriodDays`](/docs/en/settings-reference#cleanupperioddays).

Claude Code generates both of these automatically at session startup and updates them as teammates join, go idle, or leave.

The team config stores runtime state such as session IDs and tmux pane IDs, so don't create or edit it yourself. To define reusable teammate roles, use [subagent definitions](#use-subagent-definitions-for-teammates) instead.

The team config contains a `members` array with each member's name and agent ID. The lead's entry always carries the agent type `team-lead`. A teammate's entry carries whatever agent type the lead named when spawning it, whether a [built-in type](/docs/en/sub-agents#built-in-subagents) or a [subagent definition](#use-subagent-definitions-for-teammates), and omits the field when the lead named none. Teammates can read this file to discover other team members.
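This read-only sketch derives the team name from a session ID and counts the members. The helper names and the session ID are hypothetical; the demo builds a stand-in config with empty entries in a temporary directory.

```python
import json
import tempfile
from pathlib import Path


def team_name(session_id):
    """Prefix "session-" to the first eight characters of the session ID."""
    return "session-" + session_id[:8]


def member_count(home, session_id):
    """Hypothetical helper: count the members without modifying the config."""
    config = home / ".claude" / "teams" / team_name(session_id) / "config.json"
    return len(json.loads(config.read_text())["members"])


# Build a stand-in config under a temporary home directory.
fake_home = Path(tempfile.mkdtemp())
session = "1a2b3c4d-0000-0000-0000-000000000000"  # hypothetical session ID
team_dir = fake_home / ".claude" / "teams" / team_name(session)
team_dir.mkdir(parents=True)
(team_dir / "config.json").write_text('{"members": [{}, {}]}')
print(member_count(fake_home, session))  # 2
```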

There is no project-level equivalent of the team config. A file like `.claude/teams/teams.json` in your project directory is not recognized as configuration; Claude treats it as an ordinary file.

### Use subagent definitions for teammates

When spawning a teammate in either display mode, you can reference a [subagent](/docs/en/sub-agents) type from the project, user, managed, or plugin [subagent scope](/docs/en/sub-agents#choose-the-subagent-scope). This lets you define a role once, such as `security-reviewer` or `test-runner`, and reuse it both as a delegated subagent and as an agent team teammate.

To use a subagent definition, name it when you ask Claude to spawn the teammate:

```text wrap theme={null}
Spawn a teammate using the security-reviewer agent type to audit the auth module.
```

Claude Code reads the subagent definition you named and applies these parts of it to the teammate. Where a part depends on the teammate's [display mode](#choose-a-display-mode), the entry says so:

* **`tools`**: Claude Code limits the teammate to the tools in the definition's `tools` list, plus Read, Write, and Edit when the definition has [persistent memory](/docs/en/sub-agents#enable-persistent-memory) enabled. For an in-process teammate, Claude Code adds `SendMessage` to that list, and in a [session that has the Task tools](/docs/en/tools-reference#task-tool-availability) it adds `TaskCreate`, `TaskGet`, `TaskList`, and `TaskUpdate` too.
* **`model`**: Claude Code uses the definition's `model` in either display mode when your spawn prompt doesn't name one. See [how Claude Code picks a teammate's model](#specify-teammates-and-models).
* **`disallowedTools`**: for an in-process teammate, Claude Code removes the tools in the definition's `disallowedTools` from the teammate's set. `SendMessage` and the Task tools that Claude Code adds stay available even when the list names them.
* **`effort`**: for an in-process teammate, Claude Code applies the definition's [`effort`](/docs/en/sub-agents#supported-frontmatter-fields) under the [frontmatter effort rules](/docs/en/model-config#set-the-effort-level).
* **`autoCompactWindow`**: for an in-process teammate, Claude Code applies the definition's [`autoCompactWindow`](/docs/en/sub-agents#supported-frontmatter-fields) under [that field's rules](/docs/en/sub-agents#subagent-auto-compact-window). A split-pane teammate ignores the field. Requires Claude Code v2.1.296 or later.
* **Body**: for an in-process teammate, Claude Code appends the definition's body to its default system prompt as additional instructions. For a split-pane teammate, Claude Code uses the body in place of its default system prompt.
* **`skills`**: Claude Code doesn't apply the definition's `skills` to a teammate in either display mode. The teammate loads skills from your project and user settings.
* **`mcpServers`**: for a split-pane teammate, Claude Code applies the definition's `mcpServers` under the [rules for that field](/docs/en/sub-agents#scope-mcp-servers-to-a-subagent), which cover a session started with `--agent` as well. An in-process teammate ignores the field and loads MCP servers from your project and user settings.
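For an in-process teammate, the `tools` and `disallowedTools` rules combine roughly as in this sketch. The function and parameter names are hypothetical, and it leaves out the tools added for persistent memory.

```python
TASK_TOOLS = {"TaskCreate", "TaskGet", "TaskList", "TaskUpdate"}


def in_process_tools(tools, disallowed=(), has_task_tools=False):
    """Hypothetical model of an in-process teammate's tool set."""
    result = set(tools)
    result -= set(disallowed)
    # Added last, so the deny list can't remove them.
    result.add("SendMessage")
    if has_task_tools:
        result |= TASK_TOOLS
    return result


print(sorted(in_process_tools(["Read", "Bash"], disallowed=["Bash", "SendMessage"])))
# ['Read', 'SendMessage']
```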

When Claude messages an in-process teammate that is no longer running, Claude Code brings it back in the same session. The teammate gets any conversation saved for it, with the message as its next prompt. For a session you exit and resume, see [Limitations](#limitations).

For a teammate it brings back, Claude Code re-applies a definition that came from a project's `.claude/agents/` directory or an `--add-dir` directory only if you've [trusted the folder the agent file is in](/docs/en/permissions#what-runs-before-you-trust-a-folder). Trusting a parent folder doesn't count. Until then, the teammate comes back with none of the definition's tools or instructions, keeping only the tools Claude Code adds to every in-process teammate. See [the teammate's agent definition was not restored](/docs/en/errors#teammate-agent-definition-not-restored) for the notice text.

### Permissions

To cycle a running teammate's permission mode, press [`Shift+Tab`](/docs/en/permission-modes#switch-permission-modes). For a split-pane teammate, press it in the teammate's pane. For an [in-process](#choose-a-display-mode) teammate, press it while [viewing its session](#talk-to-teammates-directly); the teammate checks its mode when it starts its next turn, and in some cases runs in the lead's mode instead of the one you picked.

> [!NOTE]
>
> An in-process teammate that isn't in [plan mode](#have-teammates-plan-before-implementing) runs in the lead's mode while the lead is in [`acceptEdits`](/docs/en/permission-modes#auto-approve-file-edits-with-acceptedits-mode), [`auto`](/docs/en/permission-modes#eliminate-prompts-with-auto-mode), or [`bypassPermissions`](/docs/en/permission-modes#skip-all-checks-with-bypasspermissions-mode) mode. Switching the teammate to Manual doesn't change that, even if its status bar shows Manual.
>
> To have the teammate ask before it edits, press Enter on the `main` row in the agent panel and switch the lead to Manual mode as well. The lead and any other teammate in Manual mode then also ask before editing.

You can't set per-teammate permission modes at spawn time. A new teammate starts with the lead's mode, including `bypassPermissions` mode, which `--dangerously-skip-permissions` turns on. If the lead is in [`dontAsk` mode](/docs/en/permission-modes#allow-only-pre-approved-tools-with-dontask-mode), the teammate starts in [Manual mode](/docs/en/permission-modes#available-modes) instead. For a split-pane teammate of a lead in Manual or `dontAsk` mode, this requires Claude Code v2.1.317 or later.
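The starting mode and the in-process override can be sketched as two small functions. The function names are hypothetical, and the version requirement is left out.

```python
# Lead modes that an in-process teammate follows unless it is in plan mode.
LEAD_OVERRIDES = {"acceptEdits", "auto", "bypassPermissions"}


def starting_mode(lead_mode):
    """Hypothetical helper: the mode a new teammate starts in."""
    # "default" is the value for Manual mode.
    return "default" if lead_mode == "dontAsk" else lead_mode


def effective_in_process_mode(teammate_mode, lead_mode):
    """Hypothetical helper: the mode an in-process teammate actually runs in."""
    if teammate_mode != "plan" and lead_mode in LEAD_OVERRIDES:
        return lead_mode
    return teammate_mode


print(starting_mode("dontAsk"))                             # default
print(effective_in_process_mode("default", "acceptEdits"))  # acceptEdits
```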

An [in-process](#choose-a-display-mode) teammate runs under the lead's live allow and deny rules, so [`--disallowedTools`](/docs/en/cli-reference#cli-flags), `--tools`, and `--allowedTools` all apply to it. For a split-pane teammate, check each flag:

* **`--disallowedTools` and `--tools`**: the teammate starts with the lead's command-line deny rules and tool list. Requires Claude Code v2.1.309 or later.
* **`--allowedTools`**: Claude Code doesn't pass this flag to a split-pane teammate, so an action you allowed with it alone isn't pre-approved there. To approve those actions ahead of time, put the rules under `permissions.allow` in [`--settings`](/docs/en/settings#change-a-setting-for-one-session) when you start the lead. For example, run `claude --settings '{"permissions":{"allow":["Bash(npm *)"]}}'` in your shell. The rules apply to the lead and each split-pane teammate for that session.
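With several rules, hand-quoting that JSON gets error-prone. This sketch builds the command line instead; `lead_command` is a hypothetical helper, and it assumes a POSIX shell and Python 3.8 or later.

```python
import json
import shlex


def lead_command(allow_rules):
    """Hypothetical helper: build a claude command with inline allow rules."""
    settings = {"permissions": {"allow": list(allow_rules)}}
    payload = json.dumps(settings, separators=(",", ":"))
    # Assumption: POSIX shell quoting, which shlex.join produces.
    return shlex.join(["claude", "--settings", payload])


print(lead_command(["Bash(npm *)"]))
# claude --settings '{"permissions":{"allow":["Bash(npm *)"]}}'
```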

Answer each teammate permission prompt where it appears: in the lead session, or in a split-pane teammate's own pane. For how a teammate's plan gets approved, see [Have teammates plan before implementing](#have-teammates-plan-before-implementing).

#### Messages between agents

A message that a teammate or [one of your other Claude Code sessions](/docs/en/cross-session-messaging#how-a-session-treats-an-incoming-message) sends with `SendMessage` can't answer a permission prompt on your behalf.

In [auto mode](/docs/en/permission-modes#eliminate-prompts-with-auto-mode), the classifier applies two checks to messages between agents:

* It treats an approval claim relayed from another agent as untrusted input rather than confirmation from you.
* It reviews `SendMessage` messages before Claude Code delivers them, including structured protocol messages such as a shutdown request. A message it blocks isn't delivered. Before you rely on this review, check [which messages skip it](/docs/en/permission-modes#how-the-classifier-evaluates-actions).

### Context and communication

Each teammate has its own context window. When spawned, a teammate loads the same project context as a regular session: CLAUDE.md, MCP servers, and skills. If you start the lead with [`--setting-sources`](/docs/en/cli-reference#cli-flags), teammates load from the same restricted list of sources. Before v2.1.281, [split-pane](#choose-a-display-mode) teammates loaded every settings source.

A teammate also receives the spawn prompt from the lead. The lead's conversation history does not carry over.

**How teammates share information:**

* **Automatic message delivery**: messages that teammates send reach their recipients automatically.
* **Idle notifications**: when a teammate finishes and stops, it automatically notifies the lead and includes its final answer in the notification. A teammate whose turn ends on an API error notifies the lead that it failed and includes the error text.
* **Shared task list**: [agents that have the Task tools](/docs/en/tools-reference#task-tool-availability) can see task status and claim available work.
* **Teammate messaging**: send a message to one specific teammate by name. To reach everyone, send one message per recipient.

The lead names each teammate when spawning it, and any teammate can message any other by that name. To get predictable names you can reference in later prompts, tell the lead what to call each teammate in your spawn instruction.

### Token usage

Agent teams use significantly more tokens than a single session. Each teammate has its own context window, and token usage scales with the number of active teammates. For research, review, and new feature work, the extra tokens are usually worthwhile. For routine tasks, a single session is more cost-effective. See [agent team token costs](/docs/en/costs#agent-team-token-costs) for usage guidance.

An in-process teammate's requests fall outside the main conversation's [cache TTL bucket](/docs/en/prompt-caching#which-ttl-each-request-gets), so its cache holds for five minutes by default, including on a Claude subscription. To keep it for an hour, set [`subagentPromptCacheTtl`](/docs/en/settings-reference#subagentpromptcachettl) to `1h`. The API bills 1-hour cache writes at a higher rate.

## Use case examples

These examples show how agent teams handle tasks where parallel exploration adds value.

### Run a parallel code review

A single reviewer tends to focus on one type of issue at a time. Splitting the review criteria into independent domains gives security, performance, and test coverage thorough attention at the same time. This prompt assigns each teammate a distinct lens so their reviews don't overlap:

```text wrap theme={null}
Spawn three teammates to review PR #142:
- One focused on security implications
- One checking performance impact
- One validating test coverage
Have them each review and report findings.
```

Each reviewer works from the same PR but applies a different filter. The lead synthesizes findings across all three after they finish.

### Investigate with competing hypotheses

When the root cause is unclear, a single agent tends to find one plausible explanation and stop looking. This prompt counters that by making teammates explicitly adversarial: each one investigates its own theory and also challenges the others'.

```text wrap theme={null}
Users report the app exits after one message instead of staying connected.
Spawn 5 agent teammates to investigate different hypotheses. Have them talk to
each other to try to disprove each other's theories, like a scientific
debate. Update the findings doc with whatever consensus emerges.
```

The debate structure is the key mechanism here. Sequential investigation suffers from anchoring: once one theory has been explored, later work is biased toward it.

With multiple independent investigators actively trying to disprove each other, the theory that survives is much more likely to be the actual root cause.

## Best practices

### Give teammates enough context

Teammates load project context automatically, including CLAUDE.md, MCP servers, and skills, but they don't inherit the lead's conversation history. See [Context and communication](#context-and-communication) for details. Put anything task-specific that a teammate needs in the spawn prompt:

```text wrap theme={null}
Spawn a security reviewer teammate with the prompt: "Review the authentication module
at src/auth/ for security vulnerabilities. Focus on token handling, session
management, and input validation. The app uses JWT tokens stored in
httpOnly cookies. Report any issues with severity ratings."
```

### Choose an appropriate team size

There's no hard limit on the number of teammates, but practical constraints apply:

* **Token costs scale linearly**: each teammate has its own context window and consumes tokens independently. See [agent team token costs](/docs/en/costs#agent-team-token-costs) for details.
* **Coordination overhead increases**: more teammates means more communication, task coordination, and potential for conflicts
* **Diminishing returns**: beyond a certain point, additional teammates don't speed up work proportionally

Start with 3-5 teammates for most workflows, which balances parallel work with manageable coordination. For example, 3 teammates is a good starting point for 15 independent tasks, because each teammate gets about five.
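
That arithmetic can be sketched as a ceiling division, using the 5-6 tasks per teammate suggested under [Size tasks appropriately](#size-tasks-appropriately). The helper name `suggest_team_size` is hypothetical, and capping the result at 5 is an assumption taken from the starting range, not a limit Claude Code enforces:

```bash
# Hypothetical helper, not a Claude Code command.
# Usage: suggest_team_size TASK_COUNT [TASKS_PER_TEAMMATE]
suggest_team_size() {
  local tasks=$1
  local per=${2:-5}
  # Ceiling division, so leftover tasks still get an owner.
  local size=$(( (tasks + per - 1) / per ))
  # Assumption: cap at 5, the top of the suggested starting range.
  if [ "$size" -gt 5 ]; then
    size=5
  fi
  echo "$size"
}

suggest_team_size 15    # prints 3
suggest_team_size 24 6  # prints 4
suggest_team_size 40    # prints 5 (capped from 8)
```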

Scale up only when the work benefits from having teammates work simultaneously. Three focused teammates often outperform five scattered ones.

### Size tasks appropriately

* **Too small**: coordination overhead exceeds the benefit
* **Too large**: teammates work too long without check-ins, increasing risk of wasted effort
* **Just right**: self-contained units that produce a clear deliverable, such as a function, a test file, or a review

> [!TIP]
>
> The lead breaks work into tasks and assigns them to teammates automatically. If it isn't creating enough tasks, ask it to split the work into smaller pieces. Having 5-6 tasks per teammate keeps everyone productive and lets the lead reassign work if someone gets stuck.

### Wait for teammates to finish

Sometimes the lead starts implementing tasks itself instead of waiting for teammates. If you notice this, tell it to wait:

```text wrap theme={null}
Wait for your teammates to complete their tasks before proceeding
```

### Start with research and review

If you're new to agent teams, start with tasks that have clear boundaries and don't require writing code: reviewing a PR, researching a library, or investigating a bug. These tasks show the value of parallel exploration without the coordination challenges that come with parallel implementation.

### Avoid file conflicts

When two teammates edit the same file, one can overwrite the other's changes. Split the work so each teammate owns a different set of files.
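
One way to check a split before spawning is to list each teammate's files and look for paths that appear more than once. This sketch assumes you write those lists yourself, one path per line; the helper name `find_shared_files`, the list names, and the paths are all hypothetical:

```bash
# Hypothetical helper: prints paths that appear in more than one list.
find_shared_files() {
  local list
  # Deduplicate each list first so only cross-list repeats remain.
  for list in "$@"; do
    sort -u "$list"
  done | sort | uniq -d
}

# Placeholder ownership lists, one path per line.
workdir=$(mktemp -d)
printf '%s\n' src/api/routes.ts src/shared/types.ts > "$workdir/backend.txt"
printf '%s\n' src/ui/App.tsx src/shared/types.ts > "$workdir/frontend.txt"

find_shared_files "$workdir/backend.txt" "$workdir/frontend.txt"  # prints src/shared/types.ts
rm -r "$workdir"
```

Any path it prints needs a single owner. The check compares exact strings, so it won't notice that a directory in one list contains a file in another.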

### Monitor and steer

Check in on teammates' progress, redirect approaches that aren't working, and synthesize findings as they come in. Letting a team run unattended for too long increases the risk of wasted effort.

## Troubleshooting

### Teammates not appearing

If teammates aren't appearing after you ask Claude to spawn them:

* In in-process mode, teammates appear in the agent panel below the prompt input. Use the up and down arrow keys to select one, then press Enter to view it.
* A teammate row that disappeared after sitting idle is hidden, not stopped. Idle rows hide 30 seconds after the whole panel goes idle and reappear on the teammate's next turn. When more than three teammates are idle, the surplus rows collapse into a single `N idle agents` row that you can expand with Enter. To bring a hidden row back, send the teammate a message by name.
* Check that the task you gave Claude was complex enough to warrant a team. Claude decides whether to spawn teammates based on the task.
* If you explicitly requested split panes, ensure tmux is installed and available in your `PATH` on macOS, Linux, or WSL:
  ```bash theme={null}
  which tmux
  ```
* For iTerm2, verify the `it2` CLI is installed and the Python API is enabled in iTerm2 preferences.
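
The two split-pane tool checks can be sketched as one script. It uses the shell's `command -v` in place of `which`, and the helper name `check_tool` is hypothetical:

```bash
# Hypothetical helper: reports whether the shell can find a command.
check_tool() {
  if command -v "$1" > /dev/null 2>&1; then
    echo "$1: found"
  else
    echo "$1: missing"
  fi
}

check_tool tmux  # needed for tmux split panes
check_tool it2   # needed for iTerm2 split panes
```

This only confirms that the commands are installed. You still need to check the Python API option in iTerm2 preferences.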

### Claude spawns teammates instead of subagents

While agent teams are enabled, a subagent that Claude names in the lead's session launches as a teammate. Claude [can name subagents on its own](#how-claude-starts-agent-teams), so this can happen during delegation you never framed as team work.

To make named subagents launch as subagents again, turn agent teams off by setting `CLAUDE_CODE_EXPERIMENTAL_AGENT_TEAMS` to `0`:

```json settings.json theme={null}
{
  "env": {
    "CLAUDE_CODE_EXPERIMENTAL_AGENT_TEAMS": "0"
  }
}
```

You don't need to start a new session. Claude Code reapplies settings-file `env` values to the running session when you save, and it rereads the variable each time Claude spawns a subagent, so the next subagent Claude names launches as a subagent.

Setting the variable to `0` in your user `settings.json` overrides a shell export. Other settings sources can still enable agent teams:

* **Higher-precedence settings files**: project settings, local settings, and a `--settings` payload apply after user settings, so an `env` entry that sets the variable to `1` in any of them wins. See [Settings precedence](/docs/en/settings#settings-precedence).
* **Managed settings**: [managed settings](/docs/en/server-managed-settings) apply after every other source. If your organization enables agent teams there, ask your administrator to change the managed value.
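
To see which file might be turning the feature back on, you can search the settings files from lowest to highest precedence. This sketch assumes the usual user, project, and local file locations, runs from the project root, and uses a hypothetical helper named `show_team_flag`:

```bash
# Hypothetical helper: prints every line that mentions the variable,
# prefixed with the file it came from. Missing files are skipped.
show_team_flag() {
  local file
  for file in "$@"; do
    [ -f "$file" ] || continue
    grep -H 'CLAUDE_CODE_EXPERIMENTAL_AGENT_TEAMS' "$file" || true
  done
}

# Assumed locations, in order: user, project, local.
show_team_flag ~/.claude/settings.json .claude/settings.json .claude/settings.local.json
```

Among these files, the last line printed comes from the one with the highest precedence. The search doesn't cover a `--settings` payload or managed settings.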

After the change, Claude may still name subagents, and the name keeps working as a [`SendMessage` address](/docs/en/sub-agents#resume-subagents). Claude receives each subagent's result when it completes.

### Too many permission prompts

To reduce permission prompts from teammates, pre-approve common operations in your [permission settings](/docs/en/permissions) before spawning them.
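
A minimal sketch of an allow list, assuming an npm project; the three commands are placeholders for whatever your teammates run most often:

```json settings.json theme={null}
{
  "permissions": {
    "allow": [
      "Bash(npm run lint)",
      "Bash(npm test)",
      "Bash(git status)"
    ]
  }
}
```

Listing exact commands keeps the approval narrow. See the permission settings page for the full rule syntax.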

### Agents stopping early

A teammate may stop after encountering an error. To check its output, select it in the agent panel and press Enter in in-process mode, or switch to its pane in [split-pane mode](#choose-a-display-mode). Then either:

* Give the teammate additional instructions directly
* Spawn a replacement teammate to continue the work
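
Because teammates don't inherit the lead's conversation history, a replacement needs the current state spelled out. A sketch of such a prompt, where the teammate name, path, and error are all hypothetical:

```text wrap theme={null}
The test-writer teammate stopped after a missing dependency error. Spawn a
replacement to finish the tests in tests/auth/. Tell it which test files are
already done and what the error was so it doesn't repeat that step.
```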

A message from the lead or another teammate wakes an in-process teammate that is waiting to retry a failed API request, so it retries immediately instead of waiting for the full retry delay.

The lead can stop early too, deciding the team is finished before all tasks are actually complete. If that happens, tell it to keep going.

### Orphaned tmux sessions

How you stop teammates still running in tmux after the lead's session ends depends on where you started the lead:

* **Inside tmux**: close the teammate panes in your own tmux window
* **Outside tmux**: the panes are in a session named `claude-swarm` on a separate tmux server, which you reach with tmux's `-L` flag

To end a leftover `claude-swarm` session, follow these steps in your shell:

**1. Find the server's socket**

List tmux's sockets, and look for any named `claude-swarm-` followed by the lead's process ID:

```bash theme={null}
ls "${TMUX_TMPDIR:-/tmp}/tmux-$(id -u)/"
```

**2. Check that the lead has exited**

Replace `<lead-pid>` with the process ID from the socket name:

```bash theme={null}
ps -p <lead-pid>
```

Continue if the output shows only a header line. If it lists a process, skip this socket so you don't end a team that's still running.

**3. End the session**

Use the same `<lead-pid>` value to end the `claude-swarm` session:

```bash theme={null}
tmux -L claude-swarm-<lead-pid> kill-session -t claude-swarm
```

If you see `no server running`, the session has already ended.
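
The three steps can be sketched as one script that prints the cleanup command for each socket whose lead has exited, without running it. The helper name `list_stale_swarms` is hypothetical, and it swaps in `kill -0` for `ps -p` on the assumption that the lead ran as your own user:

```bash
# Hypothetical helper: prints one kill-session command per leftover socket.
list_stale_swarms() {
  local dir="${TMUX_TMPDIR:-/tmp}/tmux-$(id -u)"
  local socket name pid
  for socket in "$dir"/claude-swarm-*; do
    # Skip the literal pattern left behind when nothing matches.
    [ -e "$socket" ] || continue
    name=${socket##*/}
    pid=${name#claude-swarm-}
    # Ignore names whose suffix isn't a plain process ID.
    case $pid in
      '' | *[!0-9]*) continue ;;
    esac
    # kill -0 sends no signal; it fails when the process is gone.
    # Assumption: the lead ran as the current user.
    if ! kill -0 "$pid" 2> /dev/null; then
      echo "tmux -L $name kill-session -t claude-swarm"
    fi
  done
}

list_stale_swarms
```

Printing the commands instead of running them lets you review each one before ending a session.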

## Limitations

Agent teams are experimental. Current limitations to be aware of:

* **Exiting and resuming leaves in-process teammates stopped**: if the lead can't reach a teammate afterward, tell it to spawn a new one.
* **Task status can lag**: teammates sometimes fail to mark tasks as completed, which blocks dependent tasks. If a task appears stuck, check whether the work is actually done and update the task status manually or tell the lead to nudge the teammate.
* **Shutdown can be slow**: teammates finish their current request or tool call before shutting down, which can take time.
* **One team per session**: a session has exactly one team, scoped to that session. You can't create additional named teams or share a team across sessions.
* **No nested teams**: teammates cannot spawn their own teammates. Only the lead can manage the team.
* **No background subagents from in-process teammates**: an in-process teammate's own subagents run in the foreground, because a teammate's background work can't outlive the lead's process. Claude Code returns an error when a teammate spawns a subagent whose definition sets `background: true`. A teammate's `run_in_background: true` request also fails, either with an error or by running silently in the foreground. Subagents launched from the main conversation follow the [background default](/docs/en/sub-agents#run-subagents-in-foreground-or-background).
* **Lead is fixed**: the main session is the lead for its lifetime. You can't promote a teammate to lead or transfer leadership.
* **No per-teammate permission modes at spawn**: teammates start with the permission mode described under [Permissions](#permissions).
* **Split panes require tmux or iTerm2**: the default in-process mode works in any terminal.

## Next steps

Explore related approaches for parallel work and delegation:

* **Lightweight delegation**: [subagents](/docs/en/sub-agents) handle research or verification within your session and suit tasks that don't need inter-agent coordination
* **Messaging between your own sessions**: [cross-session messaging](/docs/en/cross-session-messaging) lets Claude pass findings between the sessions you run yourself
* **Manual parallel sessions**: [Git worktrees](/docs/en/worktrees) let you run multiple Claude Code sessions yourself without automated team coordination