# Manage multiple agents with agent view
Source: https://code.claude.com/docs/en/agent-view

Dispatch and manage many Claude Code sessions from one screen. Agent view shows what every session is doing and which ones need your input.

Agent view, opened with `claude agents`, is one screen for all your background sessions: what's running, what needs your input, and what's done. Dispatch new sessions, watch their state at a glance instead of scrolling through transcripts, and step in only when one needs you. Each background session is a full Claude Code conversation that keeps running without a terminal attached, so you can open it, reply, and leave whenever you want.

![Agent view in a terminal. A line at the top counts the sessions awaiting input, working, and completed. Four sessions are grouped under Needs input, Working, and Completed. Each row shows the session's name, its latest status or question, and a time. At the bottom are an input for describing a new task and a row of keyboard hints.](https://mintcdn.com/claude-code/DEDiQLmRznKLGtmF/images/agent-view-light.png?fit=max\&auto=format\&n=DEDiQLmRznKLGtmF\&q=85\&s=ea474b1cca274314b24378a8565eeb43)

Use agent view when you have several independent tasks Claude can work on without you watching every step. Dispatch a bug fix, a pull request review, and a flaky-test investigation as three rows, keep working in another window, and check back when a row shows it needs you or has a result.

To work directly in a session, attach to its row and enter the full conversation.

To compare agent view with subagents, agent teams, and worktrees, see [Run agents in parallel](/docs/en/agents). Agent view runs sessions on your machine and you dispatch each one; to have Claude start and track parallel sessions in the cloud from one conversation instead, see [Projects](/docs/en/claude-projects).

> [!NOTE]
>
> Agent view is in research preview. The interface and keyboard shortcuts may change as the feature evolves.

## Quick start

This walkthrough covers the core agent view loop: dispatch a task, watch its row update as Claude works, peek to check on it and reply, and attach for the full conversation. The session you dispatch keeps running after you close agent view, so you can leave and come back to it.

**1. Open agent view**

From your shell, run:

```bash
claude agents
```

If you haven't yet accepted the [workspace trust dialog](/docs/en/permissions#project-allow-rules-and-workspace-trust) for the directory, Claude Code shows it before agent view opens. It's the same dialog `claude` shows. Accept to save trust for the workspace and continue. If you decline, Claude Code exits without opening agent view.

Agent view opens with an input at the bottom and a table that fills in as sessions start. Press `Esc` to return to your shell; if you opened agent view by backgrounding a session with `←`, `Esc` returns to that conversation instead. Your sessions keep running while you're away and reappear the next time you open agent view.

**2. Dispatch a session**

Type a prompt describing a task and press `Enter`. A new background session starts on that task and appears as a row showing whether it's working, waiting on you, or done. The new session uses the model shown in the agent view header. [Which permission mode it starts in](#permission-mode-model-and-effort) depends on how you opened agent view.

Every prompt you enter here starts its own new session. Typing another prompt and pressing `Enter` launches a second session alongside the first rather than sending a follow-up to it. You can run several in parallel this way.

Each session uses your subscription quota independently, so see [Limitations](#limitations) before dispatching many at once.

**3. Peek and reply**

Select a row with the arrow keys and press `Space` to open the peek panel. It shows the session's most recent output, or the question it's waiting on, rather than the full transcript. Type a reply and press `Enter` to send it without leaving agent view.

**4. Attach and detach**

Press `Enter` or `→` on a row to attach when you want the full conversation. The session takes over the terminal as a full interactive Claude Code session. Press `←` on an empty prompt to detach and return to the table.

**5. Bring an existing session in**

This step needs a running session. If you followed the earlier steps, you don't have one open in this terminal, so open a regular `claude` session in another terminal and send it a message first.

To move a session you already have open into agent view, run `/bg` inside it, or press `←` on an empty prompt to background it and open agent view in one step. In a fresh session with no messages yet, `/bg` asks you to send a message first, while `←` works right away. The session keeps running and appears as a row alongside the ones you dispatched.

In a regular `claude` session, pressing `←` on an empty prompt opens agent view, and a `←` hint in the footer reports on your background sessions:

* **Hint**: the footer shows `← for agents` for ten seconds after the session opens
* **Waiting count**: while background sessions wait on your input, the same spot counts them, such as `← 2 agents`, or `← 99+ agents` when more than 99 wait. The count refreshes about every ten seconds while the terminal is focused and immediately when focus returns
* **Finished count**: when background sessions finish successfully while none wait on your input, the footer briefly shows how many finished, such as `← 2 done` for two

The waiting count briefly changes color when it goes up or down and when a background session finishes successfully. If you turn on [`prefersReducedMotion`](/docs/en/settings-reference#prefersreducedmotion), you see neither the color change nor the `done` count. In [screen reader mode](/docs/en/accessibility), the `←` hint and its counts are hidden.

### Open agent view by default

To have `claude` with no arguments open agent view instead of a new conversation, turn on a `/config` setting.

**1. Turn on the setting**

In a regular `claude` session, run `/config` and turn on **Open agents view by default**. To skip the menu, set the [`defaultToAgentsView`](/docs/en/settings-reference#defaulttoagentsview) key directly:

```text
/config defaultToAgentsView=true
```

**2. Start Claude Code**

Exit the session, then run `claude` with no arguments:

```bash
claude
```

Agent view opens in place of a new conversation.

To start a regular session while the setting is on, pass a prompt: `claude "fix the login test"`. To turn the setting off, run `/config defaultToAgentsView=false` in a regular session or in one you attach to from agent view.

## Monitor sessions with agent view

Run `claude agents` to open agent view. It takes over the full terminal and lists every session grouped by state, with pinned sessions and the ones that need you at the top. Each row shows the session's name, current activity, and age, counted from when the session was created. Once a session finishes, its age freezes at the duration of the run.

The name is tinted with the color set by [`/color`](/docs/en/commands) in that session, including when you [background a session](#from-inside-a-session) with `←` or `/background`.

By default the list shows every background session you've started, across all your projects. A session working in one repository and another in a different worktree both appear here, regardless of which directory you opened agent view from. To narrow the list to one project, pass `--cwd`:

```bash
claude agents --cwd ~/projects/my-app
```

This shows only sessions started under that directory. It still lists a session that has [moved into a worktree](#how-file-edits-are-isolated) under `~/projects/my-app/.claude/worktrees/`.
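
If you often scope the list to the repository you're in, a small wrapper can fill in the path. This is a minimal sketch: `agents_here` is a hypothetical shell function, and it assumes the Git top-level directory is the one you want to pass to `--cwd`.

```bash
# Hypothetical helper: open agent view scoped to the current repository.
agents_here() {
  # Assumption: the Git top level is the project root. Outside a repository,
  # fall back to the current directory.
  root=$(git rev-parse --show-toplevel 2>/dev/null) || root=$PWD
  claude agents --cwd "$root"
}
```

Run `agents_here` from any subdirectory of the project. Inside a linked worktree, Git reports the worktree's own root, so the list is narrower there. A view scoped with `--cwd` doesn't offer `/resume`.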

Interactive sessions you have open in other terminals don't appear until you [background them](#from-inside-a-session). [Subagents](/docs/en/sub-agents) and [teammates](/docs/en/agent-teams) a session spawns aren't listed as separate rows.

A list grouped by state looks like this:

```text
Pinned
  ✽ clawd walk cycle          Drawing the walk-cycle sprite frames          3m

Ready for review
  ∙ jump physics              Opened PR with collision fix                 #2048  2h

Needs input
  ✻ power-up design           double jump or wall climb?                    1m

Working
  ✽ collision detection       Adding swept-AABB checks to CollisionSystem   2m
  ✢ playtest level 3          all checkpoints cleared ×12                in 4m

Completed
  ✻ title screen              menu, options, and credits done               9m
  ∙ sound effects             14 SFX exported to assets/audio               4h
  … 6 more
```

### Read session state

Each row starts with an icon whose color and animation show the session's state:

| State | Icon shows as | What it means |
| :- | :- | :- |
| Working | Animated | Claude is actively running tools or generating a response |
| Needs input | Yellow | Claude is waiting on something only you can provide: an answer to a question, a permission decision, or a response to another prompt, such as a [sandbox](/docs/en/sandboxing) prompt to allow a network host or an MCP server's [request for input](/docs/en/mcp#respond-to-mcp-elicitation-requests). A command that needs an attached terminal, such as `/install-github-app` or the `/mcp` settings list, [holds an unattended session here too](#attach-to-a-session) |
| Idle | Dimmed | The session has nothing to do and is ready for your next prompt |
| Completed | Green | The task finished successfully |
| Failed | Red | The task ended with an error |
| Stopped | Grey | You stopped the session with `Ctrl+X` or `claude stop`, [its process was ended from outside Claude Code](#the-supervisor-process), or [it ended while the background service was off](#sessions-show-as-failed-after-shutdown) |

Separately, the icon's shape has its own meaning:

| Shape | What it means |
| :- | :- |
| `✻` or animated `✽` | The session process is running, or the session needs your input |
| `∙` | The process has exited. You can still peek at the row, and when you reply or press `Enter`, Claude restarts it from its saved conversation |
| `✢` | A [`/loop`](/docs/en/scheduled-tasks) session sleeping between iterations. The row shows its run count and a countdown |

The `#N` or `!N` label that can appear at the right edge of a row is a link to the session's [pull request or merge request](#pull-request-status), not part of the state icon.
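
Color and shape are two independent signals, so reading an icon amounts to two lookups. This is a minimal sketch of the two tables: `read_icon`, its lowercase color names, and its output wording are hypothetical.

```bash
# Hypothetical helper: combine an icon's color and shape into one description.
# Usage: read_icon COLOR SHAPE
read_icon() {
  # Color or animation gives the session state.
  case "$1" in
    animated) state="Working" ;;
    yellow)   state="Needs input" ;;
    dimmed)   state="Idle" ;;
    green)    state="Completed" ;;
    red)      state="Failed" ;;
    grey)     state="Stopped" ;;
    *)        state="Unknown" ;;
  esac
  # Shape gives the process status.
  case "$2" in
    "✻"|"✽") process="process running or waiting on you" ;;
    "∙")     process="process exited" ;;
    "✢")     process="loop sleeping between iterations" ;;
    *)       process="unknown shape" ;;
  esac
  echo "$state, $process"
}

read_icon green "∙"   # prints "Completed, process exited"
```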

The terminal tab title shows the awaiting-input count while agent view is open: `2 awaiting input · claude agents` when sessions need input, or `claude agents` when none do.

To read session state from a script or another program, use [`claude agents --json`](#read-session-state-from-a-script) rather than the files under `~/.claude/jobs/`.

While agent view is open, Claude Code also sends a notification through your configured [terminal notification channel](/docs/en/terminal-config#get-a-terminal-bell-or-notification) when a local background session starts needing your input, finishes, or fails. Sessions that run on a schedule, such as [`/loop`](/docs/en/scheduled-tasks) sessions, notify only when they need your input. Notifications use the same [`preferredNotifChannel` setting](/docs/en/settings-reference#preferrednotifchannel) as the rest of Claude Code and fire the [`Notification` hook](/docs/en/hooks#notification) with the `agent_needs_input` or `agent_completed` type.
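
A `Notification` hook script can branch on those two types. This is a minimal sketch: the hook receives a JSON payload on stdin with the type in its `notification_type` field. The `describe_agent_event` function is hypothetical and the sample payload shows only that field, so check the hooks reference for the full schema.

```bash
# Hypothetical hook body: read the payload from stdin and describe the event.
describe_agent_event() {
  payload=$(cat)
  # The type appears as the notification_type value in the JSON.
  case "$payload" in
    *'"agent_needs_input"'*) echo "A background session needs input" ;;
    *'"agent_completed"'*)   echo "A background session ended" ;;
  esac
}

# Sample payload, trimmed to the notification_type field.
echo '{"notification_type":"agent_needs_input"}' | describe_agent_event
# prints "A background session needs input"
```

Substring matching keeps the sketch free of dependencies. A real hook would be safer with a JSON parser, since the same text could appear inside a message.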

Background sessions don't need any terminal open to keep working. A separate [supervisor process](#the-supervisor-process) runs them, so you can close agent view, close your shell, or start a new interactive session and your dispatched work keeps going.

Session state persists on disk through auto-updates and supervisor restarts. Sessions are also preserved when your machine sleeps. Their processes resume on wake and the supervisor reconnects to them instead of treating the time gap as idle. Shutting down still stops running sessions; see [Sessions show as failed or stopped after shutdown](#sessions-show-as-failed-after-shutdown) for how to recover them.

A session that was mid-response when the machine slept can come back unresponsive. When you open a session that has stopped responding, the supervisor restarts its process and the session continues the interrupted response from where it left off.

### Row summaries

The one-line summary in each row is generated by a [Haiku-class model](/docs/en/model-config) so the row can tell you what the session is doing, what it needs, or what it produced without opening the transcript. While a session is actively working, the row text updates at most once every 15 seconds from the session's own recent output without sending a model request, and the model writes a fresh summary when each turn ends.

A working row shows what the session says it's doing, and a blocked row shows the question it's asking. During a long turn, the model also rewrites the summary every few minutes so a busy row doesn't keep showing an outdated one. The summary text fills the row's remaining width; if the terminal edge clips it, open the [peek panel](#peek-and-reply) to read the full sentence.

When the list is [grouped by directory](#organize-the-list), the summary opens with the session's state as a colored word, such as `Needs input · double jump or wall climb?`. In the default state grouping, the group header already names the state, so the row shows only the summary.

#### Cost of row summaries

The end-of-turn summary and each mid-turn rewrite are one short request through your normal provider, billed and handled under the same [data usage terms](/docs/en/data-usage) as the session itself. On a third-party provider or gateway, summaries use the model you set in [`ANTHROPIC_DEFAULT_HAIKU_MODEL`](/docs/en/model-config#environment-variables). With it unset, they use your provider's model for background tasks: see [Amazon Bedrock](/docs/en/amazon-bedrock#4-pin-model-versions), [Google Cloud's Agent Platform](/docs/en/google-vertex-ai#5-pin-model-versions), [Microsoft Foundry](/docs/en/microsoft-foundry#4-pin-model-versions), or your [gateway](/docs/en/llm-gateway-protocol#requests-and-defaults-by-connection-method).
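
On a third-party provider, the choice of summary model is a variable with a fallback. This is a minimal sketch: `summary_model` and both model names are hypothetical placeholders.

```bash
# Hypothetical helper: print the model that row summaries would use.
# Usage: summary_model PROVIDER_BACKGROUND_MODEL
summary_model() {
  # With the variable unset, use the provider's model for background tasks.
  echo "${ANTHROPIC_DEFAULT_HAIKU_MODEL-$1}"
}

# Subshells keep these changes out of your own environment.
(unset ANTHROPIC_DEFAULT_HAIKU_MODEL; summary_model provider-default)
# prints "provider-default"
(ANTHROPIC_DEFAULT_HAIKU_MODEL=my-small-model; summary_model provider-default)
# prints "my-small-model"
```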

### Pull request status

When a session [opens a pull request](#how-file-edits-are-isolated), Claude Code adds a label at the right edge of the row, linked to the pull request:

* Claude Code writes the label as `#1234` for a pull request and as `!1234` for a GitLab merge request.
* Claude Code emits the link even when it can't detect hyperlink support, for example over SSH or tmux. Set [`FORCE_HYPERLINK=0`](/docs/en/env-vars) to render the label as plain text.
* After you send a follow-up to the session, Claude Code keeps the label while the row returns to live progress.

A session that works on an existing pull request is linked to it the same way. Claude Code finds the pull request differently depending on the command Claude runs:

* When Claude uses `gh` to edit, comment on, or close a pull request, or to mark it ready, Claude Code links the pull request that the command's own output names. A `gh` command whose captured output names no pull request doesn't create a link; `gh pr merge` is the common case, because it prints its result only to an interactive terminal.
* When Claude checks a pull request out with `gh pr checkout` or pushes to a branch, Claude Code looks the branch up with `gh pr view` and links its open pull request.
* The pull request doesn't need to exist yet when Claude pushes. Claude Code retries the branch lookup after each of up to five later `git`, `gh`, `glab`, or `curl` commands run in the same directory, so a pull request created after the push, including one Claude creates through the GitHub REST API, is linked when a retry finds it.
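
The retry rule can be sketched as a budget that only qualifying commands spend. This is a minimal sketch, not Claude Code's source: `lookup_pr` and `after_command` are hypothetical, the `gh pr view` flags are the sketch's own, and the same-directory check is left out.

```bash
retries_left=5   # budget of later commands that can trigger a lookup
linked_pr=""

# Hypothetical: print the branch's pull request number if it is open.
lookup_pr() {
  gh pr view "$1" --json number,state \
    --jq 'select(.state == "OPEN") | .number' 2>/dev/null
}

# Hypothetical: call after each command that follows the push.
# Usage: after_command PROGRAM BRANCH
after_command() {
  # Only these programs trigger a retry.
  case "$1" in git|gh|glab|curl) ;; *) return 0 ;; esac
  if [ -z "$linked_pr" ] && [ "$retries_left" -gt 0 ]; then
    retries_left=$((retries_left - 1))
    linked_pr=$(lookup_pr "$2") || linked_pr=""
  fi
}
```

Under this model, a command such as `ls` spends no retry, and lookups stop once a pull request is linked or the budget reaches zero.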

When a session is linked to more than one pull request, the label shows a count instead, such as `3 PRs`, colored by the open pull request that most needs attention. Open the [peek panel](#peek-and-reply) to see them all.
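
The label text depends on the host and on how many pull requests are linked. This is a minimal sketch: `pr_label` is a hypothetical helper, and the case of several GitLab merge requests is left out.

```bash
# Hypothetical helper: format the label at the right edge of a row.
# Usage: pr_label github|gitlab NUMBER...
pr_label() {
  host=$1
  shift
  if [ $# -gt 1 ] && [ "$host" = github ]; then
    echo "$# PRs"            # several pull requests
  elif [ $# -eq 1 ] && [ "$host" = gitlab ]; then
    printf '!%s\n' "$1"      # merge request
  elif [ $# -eq 1 ]; then
    printf '#%s\n' "$1"      # pull request
  fi
}

pr_label github 1234       # prints "#1234"
pr_label gitlab 1234       # prints "!1234"
pr_label github 10 11 12   # prints "3 PRs"
```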

A GitHub pull request's number is colored by its status:

| Color | Pull request status |
| :- | :- |
| Yellow | Waiting on checks or review, or checks failed |
| Green | Checks passed and no review is blocking |
| Purple | Merged |
| Grey | Draft or closed |

For a task that ends in a pull request, check this label for the result: review and merge the pull request when its number turns green.
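
The color table can be read as a short decision rule. This is a minimal sketch: `pr_color` and its argument values are hypothetical, and it assumes a review you're still waiting on counts as blocking.

```bash
# Hypothetical helper: pick the label color for a GitHub pull request.
# Usage: pr_color open|draft|closed|merged passed|pending|failed clear|blocking
pr_color() {
  case "$1" in
    merged)       echo purple ;;
    draft|closed) echo grey ;;
    *)
      # Green needs both passing checks and no blocking review.
      # Assumption: a pending review is passed in as "blocking".
      if [ "$2" = passed ] && [ "$3" = clear ]; then
        echo green
      else
        echo yellow
      fi
      ;;
  esac
}

pr_color open passed clear   # prints "green"
pr_color open failed clear   # prints "yellow"
```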

### Peek and reply

Press `Space` on a selected row to open the peek panel. It opens with the full sentence that the row truncates at the terminal edge, which depends on the session's state:

* A session that's waiting on you: the exact question it's asking, above the reply input
* A finished session: its result
* A working session: its full status sentence

Any pull requests linked to the session are listed next. One more line appears below them for a session that's waiting on you or running in safe mode:

* A line such as `waiting 3m`: how long the session has been waiting on you. The age at the right edge of the row is a different number: it counts from when the session started
* `safe mode · customizations are off`: this session runs with [your customizations turned off](/docs/en/debug-your-config#test-against-a-clean-configuration) because you started it from your shell with `claude --bg --safe-mode`. You can leave it as it is. To continue the conversation with your customizations back on, run [`claude stop <id>`](#manage-sessions-from-the-shell) and then [`claude --resume`](/docs/en/sessions#resume-a-session), both in your shell
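
The two shell commands for leaving safe mode can be run one after the other. This is a minimal sketch: `leave_safe_mode` is a hypothetical function.

```bash
# Hypothetical helper: stop a safe-mode session, then resume a conversation
# with customizations back on.
# Usage: leave_safe_mode ID
leave_safe_mode() {
  claude stop "$1"
  claude --resume
}
```

Pass the session's ID, then choose the same conversation when `claude --resume` asks which one to continue.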

Most of the time the peek panel is enough and you don't need to open the full transcript.

Type a reply in the peek panel and press `Enter` to send it to that session. Prefix a reply with `!` to send a Bash command instead. What happens to the reply depends on the session and on what you send:

* A session that's working: `/model`, `/effort`, `/rename`, and `/usage` run right away. Other replies join the session's [message queue](/docs/en/interactive-mode#queue-messages-while-claude-works) instead of interrupting the response, and take effect [when queued input does](/docs/en/interactive-mode#when-claude-code-sends-what-you-queued). Other [commands](/docs/en/commands) wait for the turn to end, even ones that run as soon as you type them at a session's own prompt
* A reply that is exactly `/stop`: stops the session at once instead of being delivered to it, whether the session is working or waiting on you
* A [shell job](#run-a-shell-command): the reply, `/stop` included, goes to the command's terminal as typed input
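
These rules can be sketched as a routing function for a working session or a shell job. This is a minimal model, not Claude Code's source: `route_reply` and its output labels are hypothetical.

```bash
# Hypothetical model of where a peek reply goes.
# Usage: route_reply working|shell-job REPLY
route_reply() {
  if [ "$1" = shell-job ]; then
    echo terminal-input   # even /stop is typed into the command
    return 0
  fi
  case "$2" in
    /stop) echo stop-session ;;   # only an exact match stops the session
    # These four commands run right away.
    /model|"/model "*|/effort|"/effort "*|/rename|"/rename "*|/usage|"/usage "*)
      echo run-now ;;
    /*) echo after-turn ;;        # other commands wait for the turn to end
    *)  echo queued ;;            # plain replies join the message queue
  esac
}

route_reply working "use the second option"   # prints "queued"
route_reply shell-job /stop                   # prints "terminal-input"
```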

When the session is waiting on you, how you answer from the peek panel depends on what it's waiting for:

* A question with predefined choices: the panel lists the choices by number. With the reply input empty, press a choice's number to fill it in, then `Enter` to send it, or type your own answer instead
* A question without predefined choices: type your answer. When the empty input shows a suggested reply, press `Tab` to fill it in and edit it before sending
* A permission prompt or another dialog, such as a [sandbox](/docs/en/sandboxing) prompt or an MCP server's [request for input](/docs/en/mcp#respond-to-mcp-elicitation-requests): replying doesn't answer it. To answer the dialog, attach with `→` while the reply input is empty

If a [`PermissionRequest`](/docs/en/hooks#permissionrequest) or [`PreToolUse`](/docs/en/hooks#pretooluse) hook for the pending call returns output Claude Code can't validate, the row shows the hook event, `hook output invalid:`, and the validation error before the pending request's text. For a hook that fails another way, the row says the hook failed. Either way, the session still waits on the same request.

When a reply can't be delivered, the error message says whether it was saved. A reply prefixed with `!` or `/` is never saved. Claude Code sends a saved reply as the session's next prompt when you restart the session; if the reply wasn't saved, send it again.

With [voice dictation](/docs/en/voice-dictation) enabled in [hold mode](/docs/en/voice-dictation#hold-to-record), hold your push-to-talk key while the reply input is focused to dictate a reply instead of typing it. The same works in the dispatch input at the bottom of agent view.

Use `↑` and `↓` to peek at adjacent sessions without closing the panel, or `→` to attach.

### Attach to a session

Press `Enter` or `→` on a selected row to attach. Agent view is replaced by the full interactive session. When you attach, Claude posts a short recap of what happened while you were away.

While you're attached, [commands](/docs/en/commands), keyboard shortcuts, and features all work, with the exceptions below. A [`/ship` or `/steward` watch](/docs/en/ship-command-troubleshooting#a-session-setting-blocks-a-watch) doesn't start in a background session. On Linux, the [`/desktop` command](/docs/en/desktop#coming-from-the-cli) isn't available in a background session.

> [!NOTE]
>
> If you send [`/mcp`](/docs/en/mcp) or `/install-github-app` to a background session and its row shows text like `open this session to manage MCP servers`, press `Enter` on the row to attach. Then type the command again at the session's prompt. To manage a server without attaching, send `/mcp reconnect <server>`, `/mcp enable <server>`, or `/mcp disable <server>` from the [peek panel](#peek-and-reply).

Attached sessions always render in [fullscreen mode](/docs/en/fullscreen), regardless of your `tui` setting, because a background session has no terminal scrollback to append to. Scroll with `PgUp`, `PgDn`, or the mouse wheel, and press `Ctrl+O` for transcript mode. Your terminal's native scroll and tmux copy mode show only the current viewport, the same as when you run any fullscreen application.

Press `←` on an empty prompt, or run `/exit`, to detach and return to agent view, whether you opened the session from agent view or with `claude attach <id>` from your shell.

`←` also detaches while the [`/btw` overlay](/docs/en/interactive-mode#side-questions-with-%2Fbtw) is open. Requires Claude Code v2.1.257 or later. A side question that's still being answered keeps running while you're away. The next time you attach, the overlay reopens with the question still in progress or with its answer.

`Ctrl+Z` also detaches but goes back to where you started instead: agent view if you attached from there, or your shell if you ran `claude attach`. Use `Ctrl+Z` when a dialog has focus and isn't responding to `←`.

`Ctrl+C` keeps its standard interrupt behavior while attached: it cancels a running response or `!` shell command rather than detaching. Pressing `Ctrl+C` twice on an empty prompt detaches.

Detaching never stops a background session: `←`, `Ctrl+Z`, `/exit`, double `Ctrl+C`, and double `Ctrl+D` all leave it running. If you detach while a `/loop` is waiting for its next iteration, the loop keeps running and that iteration starts on schedule without you. To stop the loop before you detach, see [Stop a loop](/docs/en/scheduled-tasks#stop-a-loop). To end a session from inside it, run `/stop`.

#### Switch sessions without leaving the terminal

To switch sessions without leaving the terminal, press `←` on an empty prompt in a session you started in that terminal. The session moves to the background, and agent view opens with its row selected.

You can then open another session, go back, or exit:

* Select a row and press `Enter` to open that session.
* Press `Esc` to undo the switch and return to the conversation. If you see `Still starting`, press `Esc` again in a moment.
* Press `Ctrl+C` twice to exit to your shell.

If a tool is running when you press `←`, Claude Code waits up to about ten seconds for it to finish, then moves the session, and Claude continues the response there. Press `←` again to move the session right away. Claude Code waits longer while a [foreground subagent](/docs/en/sub-agents#run-subagents-in-foreground-or-background) is running or a permission prompt needs your answer.

If you see `Backgrounding cancelled`, do what the message says, then press `←` again.

Some work stops when the session moves:

* **A shell command Claude is running in the foreground**: it stops, and Claude may run it again in the background session. To keep it running, press `Ctrl+B` to [turn it into a background command](/docs/en/interactive-mode#background-bash-commands) while Claude Code is still waiting.
* **Foreground subagents**: they restart from the beginning if you press `←` again while they're running.
* **A prompt or `!` shell command you enter as the session moves, or a prompt still waiting on [hooks](/docs/en/hooks)**: it stops or isn't sent. To send it again, open the session and press `↑` at its prompt to bring the text back.

You can turn this shortcut off with the [`leftArrowOpensAgents`](/docs/en/settings-reference#leftarrowopensagents) setting in `/config`.

### Organize the list

Agent view groups sessions so the ones that need input are at the top, with `Ready for review` and `Needs input` above `Working` and `Completed`. These group names don't map one-to-one to the [states](#read-session-state) above: a session moves to `Ready for review` when it has an open pull request that needs review or has failing checks, and `Completed` collects finished, failed, and stopped sessions together.
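
The mapping from state to group can be sketched as follows. This is a minimal model: `group_for` is hypothetical, and idle sessions are left out because their group isn't stated here.

```bash
# Hypothetical model of how a row is assigned to a group.
# Usage: group_for STATE PR_NEEDS_ATTENTION(yes|no)
group_for() {
  # An open PR that needs review or has failing checks moves the session here.
  if [ "$2" = yes ]; then
    echo "Ready for review"
    return 0
  fi
  case "$1" in
    needs-input)              echo "Needs input" ;;
    working)                  echo "Working" ;;
    completed|failed|stopped) echo "Completed" ;;   # three states, one group
  esac
}

group_for failed no       # prints "Completed"
group_for completed yes   # prints "Ready for review"
```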

Press `Ctrl+S` to group by directory instead. Your choice persists across runs.

Within a group:

* Press `Ctrl+T` to pin a session to the top and [keep its process running](#the-supervisor-process) while idle
* Press `Shift+↑` or `Shift+↓` to reorder sessions
* Press `Ctrl+R` to rename a session
* Press `Enter` on a group header to collapse it, except while a [filter](#filter-sessions) is active, when every group stays expanded
* Press `Ctrl+X` to stop a session and `Ctrl+X` again within two seconds to delete it from the list, or `Esc` to dismiss the confirmation without deleting. The second press deletes the session even when the stop attempt fails, for example because the [background service isn't responding](#agent-view-says-the-background-service-did-not-respond). In that case the confirmation stays active for another two seconds, and the delete ends the session's process itself
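
The `Ctrl+X` behavior is a confirmation window that the first press opens. This is a minimal sketch in whole seconds: `press_ctrl_x` is hypothetical, and the extension after a failed stop is left out.

```bash
armed_until=-1   # time at which the delete confirmation expires
action=""

# Hypothetical model: record what a Ctrl+X press at time NOW does.
press_ctrl_x() {
  # A second press within two seconds confirms.
  if [ "$1" -le "$armed_until" ]; then
    action=delete
    armed_until=-1
  else
    action=stop
    armed_until=$(($1 + 2))   # open the two-second window
  fi
}

press_ctrl_x 10; echo "$action"   # prints "stop"
press_ctrl_x 11; echo "$action"   # prints "delete"
```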

Press `Ctrl+X` on a group header to delete every session in that group after confirmation, except any that Claude Code [refuses to delete](#delete-a-session-after-claude-code-refuses). See [What deleting a session removes](#what-deleting-a-session-removes) for what happens to each session's worktree. The conversation transcript stays on your local machine, available through `claude --resume`.

Completed sessions that don't fit on screen fold into a `… N more` row. The `Completed` group fills the vertical space left after the live groups. On a short terminal, the header compacts to a single summary line so sessions that are working or need input stay visible.

#### Bring back a past session

To bring a session back, type `/resume` in the [dispatch input](#dispatch-an-agent-from-agent-view). A picker opens with past sessions of the repository you opened agent view from, newest first, including sessions you deleted from the list. Sessions that already have a row aren't listed. Press `Enter` to resume the selected session as a background session, so it rejoins the list as a row.

`/resume` fails with `isn't available in agent view` in any of these cases:

* `/resume` names an ID or a search term
* The view is scoped with `--cwd`
* The view was started with [`--safe-mode`](/docs/en/cli-reference#cli-flags)
* The view was opened with a flag such as `--permission-mode` or `--settings`

If you typed anything after `/resume`, type the command again on its own. If you used one of those flags, run `claude agents` in your shell without it, then type `/resume` alone.
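
These conditions can be sketched as one check. This is a minimal model: `resume_available` is hypothetical, and its flag list covers only the flags named on this page, so it may be incomplete.

```bash
# Hypothetical check: succeed if /resume would open the picker.
# Usage: resume_available INPUT [FLAGS_PASSED_TO_CLAUDE_AGENTS...]
resume_available() {
  input=$1
  shift
  [ "$input" = /resume ] || return 1   # no ID or search term allowed
  for flag in "$@"; do
    # Assumption: other flags may block /resume too.
    case "$flag" in
      --cwd|--safe-mode|--permission-mode|--settings) return 1 ;;
    esac
  done
  return 0
}

if resume_available /resume; then echo "picker opens"; fi   # prints "picker opens"
```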

### Filter sessions

Start the dispatch input with one of these filters to narrow the list as you type:

| Filter | Shows |
| :- | :- |
| `a:<name>` | Sessions running the named agent |
| `s:<state>` | Sessions in the given state, such as `s:working`, or under the given group header, such as `s:ready` for `Ready for review`. `s:blocked` lists everything waiting on you |
| `n:<text>` | Sessions whose name or first prompt contains the text, such as `n:login`. Requires Claude Code v2.1.287 or later |
| `o:<text>` | Sessions whose result contains the text, such as `o:merged`. A bare `o:` lists every session that has reported a result |
| A pull or merge request number, such as `#1234`, or its URL | The session working on that pull request or merge request |
| Any other URL | The session whose first prompt contained that URL |

To combine filters, start with `a:`, `s:`, `n:`, or `o:` and add more, separated by spaces. The list shows the sessions that match all of them. For example, `s:blocked a:reviewer` lists the `reviewer` sessions that are waiting on you.
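
Combined filters act as a logical AND. This is a minimal sketch: `matches_all` is hypothetical, and it checks only the name for `n:`, leaving out the first prompt, the group-header aliases, and `s:blocked`.

```bash
# Hypothetical matcher: succeed only if a session satisfies every filter.
# Usage: matches_all STATE AGENT NAME RESULT FILTER...
matches_all() {
  state=$1 agent=$2 name=$3 result=$4
  shift 4
  for f in "$@"; do
    case "$f" in
      s:*) [ "$state" = "${f#s:}" ] || return 1 ;;
      a:*) [ "$agent" = "${f#a:}" ] || return 1 ;;
      n:*) case "$name" in *"${f#n:}"*) ;; *) return 1 ;; esac ;;
      o:*)
        [ -n "$result" ] || return 1   # a bare o: still needs a result
        case "$result" in *"${f#o:}"*) ;; *) return 1 ;; esac
        ;;
      *) return 1 ;;
    esac
  done
  return 0
}

if matches_all working reviewer "login fix" "" s:working a:reviewer; then
  echo "listed"   # prints "listed": both filters match
fi
```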

While a filter is active, groups you collapsed expand to show their matches and a match is selected, so pressing `Enter` opens it. Clear the input to remove the filter, and those groups collapse again.

### Keyboard shortcuts

Press `?` in agent view to see shortcuts in context. The table below summarizes them.

| Shortcut | Action |
| :- | :- |
| `↑` / `↓` | Move between rows |
| `PgUp` / `PgDn` | Move up or down by a screenful of rows |
| `Home` / `End` | Jump to the first or last row |
| `Enter` | Attach to the selected session, or submit the input's text if it isn't a [filter](#filter-sessions) |
| `Space` | Open or close the peek panel for the selected session |
| `Shift+Enter` | Insert a newline in the dispatch input, [as in the main prompt](/docs/en/terminal-config#enter-multiline-prompts) |
| `Ctrl+Enter` | Dispatch and attach immediately, in terminals where the `?` overlay lists `ctrl+enter to start and open` |
| `→` | Attach to the selected session |
| `Alt+1`..`Alt+9` | Attach to session 1–9 in the focused session's directory |
| `Tab` | On an empty input, browse all subagents. Otherwise apply the highlighted suggestion |
| `Ctrl+S` | Switch grouping between state and directory |
| `Ctrl+T` | Pin or unpin the selected session |
| `Ctrl+F` | Find sessions by name, with the [`n:` filter](#filter-sessions) |
| `Alt+↑` / `Alt+↓` | Jump to the previous or next group header |
| `Ctrl+R` | Rename the selected session |
| `Ctrl+G` | Open the dispatch prompt in your `$VISUAL` or `$EDITOR` |
| `Ctrl+J` | Insert a newline in the dispatch input |
| `Ctrl+X` | Stop the session; press again within two seconds to delete it |
| `Shift+↑` / `Shift+↓` | Reorder the selected session |
| `Esc` | Close the peek panel, clear the input, or exit. On Claude Code v2.1.323 or later, clearing a prompt takes two presses. When you opened agent view by backgrounding your session with `←`, the final `Esc` returns to that conversation instead of exiting. With [vim editor mode](/docs/en/interactive-mode#vim-editor-mode) on, pressing `Esc` in the input switches from INSERT to NORMAL mode and keeps your text, as in the main prompt |
| `Ctrl+Y` | In the dispatch input, restore the text you last cleared, or removed with `Ctrl+K`, `Ctrl+U`, or `Ctrl+W`. When agent view exits, that text is gone |
| `Ctrl+C` | Clear the input; press twice to exit. While text on screen is selected, the press clears the selection instead, copying it first unless [selecting already copied it](/docs/en/settings-reference#copyonselect) |
| `Ctrl+D` | Delete the character after the cursor. On Claude Code v2.1.311 or later, press twice on an empty dispatch input to exit |
| `?` | Show shortcuts |

The shortcuts that have an action in the [`Agents` context](/docs/en/keybindings#agents-actions) follow your [`keybindings.json`](/docs/en/keybindings). So does `Ctrl+G`, through the `Chat` context's `chat:externalEditor` binding.

## Dispatch new agents

You can dispatch new background sessions from agent view, send or copy an existing interactive session to the background, or start one directly from the shell.

### Dispatch an agent from agent view

Type a prompt in the input at the bottom of agent view and press `Enter` to start a new background session. The session is named automatically from the prompt; rename it later with `Ctrl+R`.

The automatic name is a short label written by a [Haiku-class model](/docs/en/model-config). If you [rename the session](/docs/en/sessions#name-your-sessions) later, the new name appears on its row.

Paste an image into the prompt to include a screenshot or diagram with the task.

Pasted text longer than 800 characters or three lines collapses to a `[Pasted text #N]` placeholder so the input stays on one line; the full text is sent when you dispatch. To review or edit the collapsed text before dispatching, paste the same text again and the placeholder expands back into the input.
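
The two thresholds can be modeled as a quick check. This is a minimal sketch: `would_collapse` is a hypothetical helper that uses the shell's own character and line counts.

```bash theme={null}
# Hypothetical helper: succeeds when the text is over 800 characters or over 3 lines.
would_collapse() {
  chars=${#1}
  # The added newline makes wc count the last line; $(( )) strips padding from wc.
  lines=$(( $(printf '%s\n' "$1" | wc -l) ))
  [ "$chars" -gt 800 ] || [ "$lines" -gt 3 ]
}
```

For example, `would_collapse "$(cat task.txt)" && echo collapses` checks a hypothetical `task.txt` before you paste it.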

Prefix or mention parts of the prompt to control how the session starts:

| Input | Effect |
| :- | :- |
| `<agent-name> <prompt>` | If the first word matches a custom [subagent](/docs/en/sub-agents) name, that subagent runs as the session's main agent |
| `@<agent-name>` | Mention a custom subagent anywhere in the prompt to run it as the main agent |
| `@<repo>` | Mention a repository to run the session there. See [Dispatch to a specific directory](#dispatch-to-a-specific-directory) for which repositories are listed |
| `/<command>` | Suggest [skills](/docs/en/skills) and [commands](/docs/en/commands) to dispatch as the prompt |
| `! <command>` | Run a shell command as a background job instead of starting a Claude session. The job appears as a row you can attach to, watch, and detach from |
| `#<number>` or a pull or merge request URL | If a session is already working on that pull request or merge request, Claude Code selects its row instead of dispatching a new session |

A small set of commands run in agent view itself instead of dispatching:

* `/exit` and `/quit` close agent view
* `/logout` signs you out
* `/model`, `/effort`, and `/fast` set [what the sessions you dispatch next start with](#set-the-model-effort-and-fast-mode). `/effort` and `/fast` require Claude Code v2.1.299 or later
* `/login` opens the sign-in dialog so you can sign in again without attaching to a session
* A bare `/resume`, or its `/continue` alias, opens a picker of the repository's past sessions to [bring one back](#bring-back-a-past-session) as a background session

Skills, your own commands, and prompt-expanding built-ins such as `/init` are sent to a new background session as its first prompt. The hint `isn't available in agent view` means the built-in command you entered didn't run. To run it, [attach to a session](#attach-to-a-session) and enter it there. Everything you typed stays in the input next to the hint so you can edit it.

Packaging a recurring task as a [skill](/docs/en/skills) lets you start the same workflow from agent view repeatedly without retyping the prompt.

When the same `@name` matches both a subagent and a sibling repository, the subagent takes precedence. The bare first-word match also applies, so a prompt that happens to begin with one of your subagent names dispatches that subagent rather than treating the word as plain text. Use the `@` form when you want to be explicit, or start the prompt with a different word to avoid the match.
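
The two matching rules can be sketched as follows. This is a model of the behavior described here, not Claude Code's parser; the helper functions and the `code-reviewer`, `docs`, and `api` names are hypothetical.

```bash theme={null}
# Hypothetical names: "docs" is both a subagent and a repository.
subagents="code-reviewer docs"
repos="docs api"

# Succeeds when the space-separated list in $1 contains the word in $2.
contains() {
  case " $1 " in *" $2 "*) return 0 ;; *) return 1 ;; esac
}

# What an @name refers to: subagents are checked before repositories.
resolve_mention() {
  if contains "$subagents" "$1"; then echo "subagent"
  elif contains "$repos" "$1"; then echo "repository"
  else echo "no match"
  fi
}

# Which subagent, if any, the first word of a prompt selects.
first_word_agent() {
  first=${1%% *}
  if contains "$subagents" "$first"; then echo "$first"; else echo "none"; fi
}

resolve_mention docs                         # subagent
resolve_mention api                          # repository
first_word_agent "docs are out of date"      # docs
first_word_agent "the docs are out of date"  # none
```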

#### Dispatch to a specific directory

A new session runs in the directory you opened agent view from. To target a different directory, use any of these:

* Open `claude agents` in that directory.
* Open `claude agents` in a parent directory and mention a child repository with `@<repo>` in the prompt. Typing `@` lists these targets:

  * Git repositories one level below the launch directory
  * The registered [git worktrees](/docs/en/worktrees) of the repository you launched from that live inside its directory tree, such as the ones Claude creates under `.claude/worktrees/`, labeled with their checked-out branch
  * Any directory that already has a session in the list

  A directory whose name contains a space isn't listed.
* From the shell, `cd` into the directory and run `claude --bg "<prompt>"`.

When agent view is grouped by directory, dispatching sends the prompt to the selected row's directory, so you can select a group and dispatch into it without retyping the path.
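
The shell route can be wrapped so you don't have to leave your current directory. A minimal sketch, where `dispatch_in` is a hypothetical helper:

```bash theme={null}
# Hypothetical helper: start a background session in directory $1 with prompt $2.
dispatch_in() {
  # The subshell keeps the cd from changing your own working directory,
  # and && skips the dispatch when the directory doesn't exist.
  (cd -- "$1" && claude --bg "$2")
}
```

Because the path is quoted, a call such as `dispatch_in "$HOME/src/my app" "update the changelog"` (a hypothetical path) also reaches a directory whose name contains a space, which `@` doesn't list.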

### Send or copy a session to the background

Two commands move work from the session you're in to the background: `/background` sends the current conversation there and frees your terminal, and `/fork` sends a copy while you keep working where you are.

#### Send the session to the background

Run `/background` or its alias `/bg` to move the current conversation into a background session. Pass a prompt such as `/bg run the test suite and fix any failures` to give one more instruction first. If Claude is responding when you run `/bg`, the response continues in the background session.

> [!NOTE]
>
> While a [`/ship` or `/steward` watch](/docs/en/ship-command) is on, `/bg` leaves the session in the foreground and prints the reason. See [Messages during a watch](/docs/en/ship-command-troubleshooting#messages-during-a-watch).

If you exit a session while certain background work is running, such as subagents or workflows, a `Background work is running` dialog warns that the work will stop. Choose `Move to background and exit` to background the session the same way `/background` does and return to your shell. The option isn't shown when agent view is [turned off](#turn-off-agent-view).

If a different background session on the list already has the conversation's name, Claude Code numbers the new row's name, such as `my-session (2)`, and leaves the existing row's name alone. To rename the new row, select it in agent view and press `Ctrl+R`.

#### Copy the session with /fork

Run `/fork` to copy the current conversation into a new background session while the original keeps running. The copy starts with everything in the conversation up to that point; for its working directory, see [Where the copy runs](#where-the-copy-runs). It also carries over the model, permission mode, effort level, and any directories or "don't ask again" permission grants you added during the session. The copy appears as its own row in agent view.

After the fork, the two conversations are independent: nothing the copy does enters the original conversation on its own, though in sessions where [cross-session messaging](/docs/en/cross-session-messaging) is enabled, either session's Claude can explicitly message the other.

When [agent view is turned off](#turn-off-agent-view), `/fork` starts a [forked subagent](/docs/en/sub-agents#fork-the-current-conversation) instead of copying the session.

##### Prompt the copy and open its session

Pass a prompt such as `/fork open a draft pull request with the work so far` and the copy starts working on it immediately. Without a prompt the copy waits for its first instruction: select its row in `claude agents` and press `Space` to send one, or run `claude attach <id>`. The selected row shows `space to send it a prompt` while it waits.

The `/fork` confirmation is one line showing the copy's state, such as `session running`, the name of its agent-view row, and its session ID for `claude attach`. Click the name to switch into the copy: this session moves to the background, the same as pressing `←`, and agent view opens the copy's session.

##### Where the copy runs

Except when the copy [edits in place](#how-file-edits-are-isolated), Claude Code instructs it to create a worktree of its own before making code changes. Outside a git repository, only a copy moved out of a hook-created worktree gets the instruction; with no [`WorktreeCreate` hook](/docs/en/hooks#worktreecreate), the copy edits in place. A copy moved out of your worktree is also told never to edit, run commands in, or enter that worktree, whatever the isolation setting.

Where the copy starts depends on where the current session is running:

* Like any dispatched session, the copy [moves into its own worktree before editing files](#how-file-edits-are-isolated). In that case the confirmation doesn't mention where the copy runs.
* When your session moved into its linked [worktree](/docs/en/worktrees) after it started, the copy starts back where the session was before the move and, unless it [edits in place](#how-file-edits-are-isolated), makes its code changes in a worktree of its own there. When your worktree is checked out on a branch, that instruction also tells a copy whose task builds on your work to base its new branch on yours, since your branch stays checked out in your worktree. The confirmation ends with `runs in the origin tree`.
* When you launched the session inside a linked worktree of a repository that has a main working tree, the copy starts in that main working tree, with the same worktree-of-its-own rule but no branch instruction. The confirmation ends with `runs in the origin tree` here too.
* A session launched inside a worktree of a bare-repository layout has no main working tree to return to, so the copy stays where it is, and the confirmation ends with `edits this checkout`. The same note appears when worktree isolation is [turned off](#how-file-edits-are-isolated) in a session that isn't inside a linked worktree, because the copy then edits the files you have open.

##### Sessions that can't be forked

Sessions started with launch flags the copy wouldn't inherit, such as a replaced system prompt or a `--tools` allowlist, can't be forked; Claude Code says so instead of making a partial copy. A session dispatched from agent view forks normally: the copy is launched with the same [agent definition](/docs/en/sub-agents) and appended instructions as the session it came from.

#### What carries over when you background

When you background the session, each kind of in-flight background work either carries over to the background session, continues only when Claude relaunches it there, or stops:

* **Carries over**: running background shell commands, backgrounded subagents, and scheduled tasks you created with [`/loop`](/docs/en/scheduled-tasks) keep running in the background session. A subagent moves together with everything it started, so it carries over only when all of that work can move too. An MCP task on a remote server [can also carry over](/docs/en/mcp#exit-clear-or-resume-while-an-mcp-task-runs).
* **Continues only when Claude relaunches it**: a running [dynamic workflow](/docs/en/workflows). If the workflow hasn't continued when you check on the background session, [ask Claude to relaunch it](#dynamic-workflows-when-you-background).
* **Stops**: work that can't move to the background session, such as a running [monitor](/docs/en/tools-reference#monitor-tool). When any such work is running, Claude Code shows the `Background this session?` dialog so you can confirm before it stops the work. A backgrounded subagent that owns a monitor stops along with the monitor.

Configuration flags from the original launch carry through to the backgrounded session, so its MCP servers, settings, and fallback model remain in effect:

* `--mcp-config` and `--strict-mcp-config`
* `--settings`
* `--setting-sources`
* `--add-dir`
* `--plugin-dir`
* `--fallback-model`
* `--allow-dangerously-skip-permissions`

Directories you added during the session with [`/add-dir`](/docs/en/permissions#additional-directories-grant-file-access-not-configuration) also carry through. Carrying `--allow-dangerously-skip-permissions` keeps `bypassPermissions` reachable in the backgrounded session, but it doesn't grant anything new: the mode still needs your [acceptance of the bypass disclaimer](/docs/en/permission-modes#skip-all-checks-with-bypasspermissions-mode) on record.

##### Dynamic workflows when you background

If a [dynamic workflow](/docs/en/workflows) hasn't continued after you backgrounded its session, ask Claude to [relaunch the workflow](/docs/en/workflows#resume-after-you-leave-the-session). The run continues only when Claude relaunches it in the background session, and Claude Code can ask you to approve that relaunch first. The session's conversation shows a notice that the workflow `could not be resumed`.

When Claude relaunches the workflow, any of its subagents that were still running when you backgrounded the session start over and spend their tokens again. If you press `←` or run `/background` while any are still running, the `Background this session?` dialog says how many. To let them finish first, choose `Stay`.

### Dispatch an agent from your shell

Pass `--bg` or its long form `--background` to start a session that goes straight to the background:

```bash theme={null}
claude --bg "investigate the flaky SettingsChangeDetector test"
```

The prompt is the positional argument, not a `-p` value. Claude Code rejects `--bg` combined with `-p` or `--print` before any session is created, because `--print` never starts the interactive session that `claude agents` attaches to.

If you run `claude --bg` from a terminal in a directory you haven't [trusted](/docs/en/permissions#project-allow-rules-and-workspace-trust), the workspace trust dialog appears first and the session starts once you accept. If you decline, Claude Code exits without starting a session. Where no dialog can appear, such as in a script, the command exits with a [`Workspace not trusted`](/docs/en/errors#workspace-not-trusted-when-dispatching-a-background-session) error instead.
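
A script can catch that error and say what to do next. This is a sketch that looks for `Workspace not trusted` in the command's output. The `dispatch_checked` name is hypothetical.

```bash theme={null}
# Hypothetical helper: dispatch prompt $1 and explain a trust failure.
dispatch_checked() {
  output=$(claude --bg "$1" 2>&1)
  case $output in
    *"Workspace not trusted"*)
      echo "Run claude --bg from a terminal in $PWD and accept the trust dialog" >&2
      return 1 ;;
    *)
      # Pass any other output through unchanged.
      printf '%s\n' "$output" ;;
  esac
}
```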

To run a specific [subagent](/docs/en/sub-agents) you have defined, such as a `code-reviewer`, as the session's main agent, combine `--bg` with `--agent`:

```bash theme={null}
claude --agent code-reviewer --bg "address review comments on PR 1234"
```

If the name doesn't match any of your subagents, the launch fails: Claude Code prints a `no agent named` warning and still reports the session as backgrounded, but the session exits immediately with an `--agent '<name>' not found` error.

When the backgrounded session later resumes or restarts, Claude Code restores the agent and its tool restrictions; for its system prompt, see [System prompt flags in resumed conversations](/docs/en/cli-reference#system-prompt-flags-in-resumed-conversations). It searches the session's own directory for the agent first, provided you've [trusted that workspace](/docs/en/permissions#project-allow-rules-and-workspace-trust), so a project-scoped agent still loads when the session is resumed from another directory. If the agent no longer exists, the session continues with the default tools and its transcript opens with a [warning naming the agent](/docs/en/errors#session-agent-no-longer-available).

To continue an existing conversation in the background, pass its full session ID with `--resume`:

```bash theme={null}
claude --resume 1f0e2c9a-6d0b-4c11-9f39-2a77c1d4e8b5 --bg "pick up where you left off and finish the migration"
```

On v2.1.257 or later, Claude Code either continues that session under the same ID, or starts a copy under a new ID and prints a `note:` line explaining why it couldn't continue in place. When the session continues in place, `claude agents` shows one row for it.

When you combine `--bg` with `--continue`, a bare `--resume`, or `--resume` with a name or file path, Claude Code always starts such a copy. Add `--fork-session` to start a copy on purpose, without the note.
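
A deliberate copy might look like the following sketch. The `copy_to_background` wrapper is hypothetical; the flags are the ones described here.

```bash theme={null}
# Hypothetical helper: copy conversation $1 into a new background session
# and give the copy prompt $2. --fork-session asks for a copy explicitly.
copy_to_background() {
  claude --resume "$1" --fork-session --bg "$2"
}
```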

Pass `--name` to set the session's display name in agent view instead of the auto-generated one:

```bash theme={null}
claude --bg --name "flaky-test-fix" "investigate the flaky SettingsChangeDetector test"
```

After backgrounding, Claude Code prints the session's short ID and the commands for managing it. When the service that hosts background sessions isn't already running, `--bg` may first print `Starting background service…` above this output. When you pass `--name`, the name appears after the short ID:

```text theme={null}
backgrounded · 7c5dcf5d · flaky-test-fix
  claude agents             list sessions
  claude attach 7c5dcf5d    open in this terminal
  claude logs 7c5dcf5d      show recent output
  claude stop 7c5dcf5d      stop this session
```
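
To reuse the short ID in a script, you could read it from the `claude attach` line. This is a minimal sketch based on the sample output above; `short_id` is a hypothetical helper.

```bash theme={null}
# Hypothetical helper: print the third field of the "claude attach <id>" line.
short_id() {
  awk '$1 == "claude" && $2 == "attach" { print $3 }'
}
```

For example, `id=$(claude --bg "run the test suite" 2>&1 | short_id)` followed by `claude logs "$id"`. Matching on the `attach` line ignores any `Starting background service…` line and works with or without `--name`.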

#### Prompts that contain `--bg`

A prompt that mentions `--bg` or `--background` is delivered as typed, and so is a reply of `--bg` that you send to a background session. For example, this command starts one background session, and the second `--bg` is part of its prompt:

```bash theme={null}
claude --bg "find out why --bg sessions are slow to start on this machine"
```

Claude Code treats `--bg` or `--background` as the flag only when it's a whole argument in a position where a flag can stand: before any bare `--` separator and not where another flag expects its value. Put the flag first, as in `claude --bg "<prompt>"`.

Where the position is ambiguous, such as after a run of combined short flags, Claude Code starts nothing. It exits with [`Couldn't tell whether --bg is a flag or text here`](/docs/en/errors#couldnt-tell-whether-bg-is-a-flag-or-text) instead.

#### Run a shell command

To run a shell command as a background job instead of a Claude session, pass `--exec`. The following example runs `pytest -x` as a background job:

```bash theme={null}
claude --bg --exec 'pytest -x'
```

From agent view, dispatch the same kind of job by typing `!` as the first character of the dispatch input: the `!` shows as a prefix, everything after it is the command, and `Enter` starts the job.

The command runs as a PTY-backed job and appears as a row in agent view, with the most recent line of output as its status. A shell job runs the command in place of Claude, so no model is invoked and the output isn't sent to any session.

To see the output, attach to the row, press `Space` to peek without attaching, or run `claude logs <id>` from your shell. The captured output stays in memory and isn't written to disk. The row and its output are removed automatically about five minutes after the command exits, so read the output before then if you need the result.
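
One way to keep the result is to copy it to a file yourself before the row cleans up; `save_job_log` is a hypothetical helper.

```bash theme={null}
# Hypothetical helper: save the output of job $1 to file $2.
save_job_log() {
  claude logs "$1" > "$2" 2>&1
}
```

`claude logs` shows recent output, so for a long-running job the saved file may not hold everything the command printed.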

### How file edits are isolated

When you dispatch a background session from agent view or start one with `claude --bg`, the session starts in your working directory. Before editing files, Claude moves the session into an isolated [git worktree](/docs/en/worktrees) under `.claude/worktrees/`, so parallel sessions can read the same checkout but each writes to its own. Once the session is in its worktree, Claude Code [enforces worktree isolation](/docs/en/worktrees#how-claude-code-enforces-isolation) for the session and for any subagents it spawns.

Claude skips the worktree when:

* You [moved a session you already had open to the background](#from-inside-a-session) with `←` or `/background`. That session keeps editing files where it was already working
* The session is already inside a linked git worktree
* The file that Claude is editing is inside a linked git worktree, such as one that the session or its subagent created with `git worktree add`
* The working directory isn't a git repository and no [`WorktreeCreate` hook](/docs/en/hooks#worktreecreate) is configured
* The write is outside the working directory
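
To check whether a directory is inside a linked worktree before you dispatch there, you can compare git's per-worktree directory with its shared one. This is a plain git check, not necessarily the one Claude Code runs; `in_linked_worktree` is a hypothetical helper, and `--path-format` needs Git 2.31 or later.

```bash theme={null}
# Hypothetical helper: succeeds when directory $1 is inside a linked git worktree.
in_linked_worktree() {
  # Fails, and so returns 1, when $1 isn't in a git repository.
  git_dir=$(git -C "$1" rev-parse --path-format=absolute --git-dir 2>/dev/null) || return 1
  common_dir=$(git -C "$1" rev-parse --path-format=absolute --git-common-dir) || return 1
  # The two paths match in the main working tree and differ in a linked worktree.
  [ "$git_dir" != "$common_dir" ]
}
```

For example, `in_linked_worktree . && echo "already in a linked worktree"`.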

To turn off worktree isolation for a repository where git worktrees are impractical, set [`worktree.bgIsolation`](/docs/en/settings-reference#worktree-bgisolation) to `"none"`. Background sessions then edit your working copy directly without moving into a worktree first. Add the setting to the project's `.claude/settings.json`:

```json theme={null}
{
  "worktree": {
    "bgIsolation": "none"
  }
}
```

Outside a git repository, sessions write to the working directory directly and aren't isolated from each other, so avoid dispatching parallel sessions that edit the same files. If you use a different version control system, configure a [`WorktreeCreate` hook](/docs/en/worktrees#non-git-version-control) and Claude isolates edits the same way it does for git.

When the hook fails in a directory that isn't a git repository, Claude skips isolation for that directory and edits the working directory in place. In a session that Claude isolates, the `Edit`, `Write`, and `NotebookEdit` tools refuse paths in the main checkout under the current directory until Claude moves the session into its worktree.

To find a session's worktree path, attach and check its working directory.

A [subagent](/docs/en/sub-agents) the background session spawns inherits the session's working directory. Once the session is in a worktree, the subagent's file edits land in that worktree rather than in your working copy. To give a subagent its own separate worktree instead, set [`isolation: worktree`](/docs/en/sub-agents#supported-frontmatter-fields) in its frontmatter or pass `isolation: "worktree"` when spawning it.
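
The frontmatter route might look like the following sketch, which writes a project subagent definition under `.claude/agents/`. The `migration-writer` agent, its description and prompt, and the helper function are hypothetical.

```bash theme={null}
# Hypothetical helper: define a worktree-isolated subagent in project directory $1.
write_isolated_agent() {
  mkdir -p "$1/.claude/agents"
  # The name, description, and prompt are placeholders; isolation is the relevant field.
  cat > "$1/.claude/agents/migration-writer.md" <<'EOF'
---
name: migration-writer
description: Writes database migrations in a separate worktree
isolation: worktree
---
Write the requested migration and report the files you changed.
EOF
}
```

Run `write_isolated_agent .` from the project root to create the file.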

When a background session has made code changes in a worktree Claude entered, Claude Code instructs Claude to preserve the work before finishing, so it survives if you delete the session and its worktree:

* **Commit and push**: Claude commits without asking, and pushes the branch when the repository has a remote.
* **Draft pull request**: Claude opens one when the task calls for it, and the [`#N` label](#pull-request-status) appears on the row.
* **Your git instructions take precedence**: if the task, `CLAUDE.md`, or [memory](/docs/en/memory) says you handle committing or pushing yourself, Claude leaves git to you.

Whatever the task, Claude ends the job with a report saying what it did and where the work is: a path, a branch, a pull request, or the answer itself.

#### What deleting a session removes

Delete a session with `Ctrl+X` twice in [agent view](#organize-the-list) or with [`claude rm`](#manage-sessions-from-the-shell). The session disappears from the list, unless Claude Code [refuses to delete it](#delete-a-session-after-claude-code-refuses). Its transcript stays on your machine, available through `claude --resume`.

What happens to a worktree Claude created for the session depends on how you delete the session:

* Agent view removes it, including uncommitted changes, so commit what you want to keep first.
* `claude rm` keeps it, along with the session row, when it has uncommitted changes.

One reason Claude Code refuses to delete a session is [unpushed commits in its worktree](/docs/en/errors#worktree-has-commits-that-are-not-pushed-anywhere). To keep those commits, push them before you delete the session.
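
Before deleting, you can check a worktree for both uncommitted changes and unpushed commits with plain git. This is a minimal sketch, not the check Claude Code runs; `worktree_is_saved` is a hypothetical helper.

```bash theme={null}
# Hypothetical helper: succeeds when worktree $1 has nothing left to commit or push.
worktree_is_saved() {
  # Lists modified, staged, and untracked files; empty when the tree is clean.
  changes=$(git -C "$1" status --porcelain) || return 1
  # Counts commits reachable from HEAD but not from any remote-tracking branch.
  unpushed=$(git -C "$1" rev-list --count HEAD --not --remotes) || return 1
  [ -z "$changes" ] && [ "$unpushed" -eq 0 ]
}
```

For example, `worktree_is_saved <path> && claude rm <id>`. Files matched by `.gitignore` don't appear in `git status --porcelain`, so copy out any of those you want to keep.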

Some worktrees stay on disk, whether you use agent view or `claude rm`:

* If you created a worktree yourself and started the session from inside it, the worktree stays on disk for you to keep or remove.
* If a worktree directory Claude created inside your repository no longer has its `.git` file, the directory stays on disk for you to remove. The worktree's branch stays in the repository, so you keep the commits on that branch.
* If you see `worktree kept because session <id> also uses it`, another session shares the worktree. The session you deleted leaves the list, and the worktree stays on disk with its uncommitted changes. To remove the worktree, wait until the other session finishes, commit and push what you want to keep, then delete that session too.

##### Delete a session after Claude Code refuses

When Claude Code refuses to delete a session because of its worktree, follow the message it shows. If the message names unpushed commits, see [Worktree has commits that are not pushed anywhere](/docs/en/errors#worktree-has-commits-that-are-not-pushed-anywhere).

##### Resolve a `Worktree not removed` message

A `Worktree not removed` message means Claude Code or your [`WorktreeRemove` hook](/docs/en/hooks#worktreeremove) didn't finish removing the session's worktree. Push any commits and copy out any files you want to keep, then follow the message.

##### Resolve a `files that weren't checked against a repository` message

This message from `claude rm` means files remain in a worktree directory that isn't inside any git repository or that a [`WorktreeCreate` hook](/docs/en/hooks#worktreecreate) manages. Copy out any files you want to keep.

The following table shows how to clear the directory with and without worktree hooks:

| Your case | What to do |
| :- | :- |
| No `WorktreeCreate` hook manages the directory | To discard the files, press `Ctrl+X` twice on the session's row in agent view. Or remove the directory yourself, then run `claude rm <id>` again |
| A `WorktreeCreate` hook manages the directory, and you have a [`WorktreeRemove` hook](/docs/en/hooks#worktreeremove) | To try removing the directory with your hook, press `Ctrl+X` twice on the session's row in agent view. Or remove the directory yourself, then run `claude rm <id>` again |
| A `WorktreeCreate` hook manages the directory, and you have no `WorktreeRemove` hook | Remove the directory yourself, then run `claude rm <id>` again |

### Set the model, effort, and fast mode

In agent view, type `/model`, `/effort`, or `/fast` in the [dispatch input](#dispatch-an-agent-from-agent-view) and press `Enter`. The sessions you dispatch afterward start with what you set. Your choice stays with that agent view window and isn't saved to a settings file. `/effort` and `/fast` require Claude Code v2.1.299 or later, as does `/model` typed with nothing after it.

Give the value after the command, or type the command alone to choose one from a list:

* **Model**: `/model <name>`, for example `/model opus`
* **[Effort level](/docs/en/model-config#adjust-effort-level)**: `/effort` with `low`, `medium`, `high`, `xhigh`, or `max`, for example `/effort high`. To start sessions in [ultracode](/docs/en/workflows#let-claude-decide-with-ultracode), open agent view from your shell with [`claude agents --effort ultracode`](#dispatch-defaults) instead; the dispatch input doesn't accept `/effort ultracode`
* **Fast mode**: `/fast on` or `/fast off`. First use `/model` to pick one of the [models that support fast mode](/docs/en/fast-mode). A session you dispatch starts in fast mode only if fast mode is [available to you](/docs/en/fast-mode#requirements). To check whether new sessions get fast mode, read the hint under the dispatch input, not the agent view header

To undo a choice, give `default` as the value, for example `/effort default`.

The following example dispatches one session on Opus and the next on Sonnet:

```text theme={null}
/model opus
refactor auth
/model sonnet
run the test suite
```

Each background session can run on a different model. To override it for one session:

* From the shell, pass `--model` with `claude --bg`.
* Attach to a running session and run `/model` to switch. A pick from the picker, or a typed `/model <name>`, saves as your default for new sessions unless you press `s` in the picker for a session-only switch. A session-only switch persists if the session is respawned.
* Dispatch a [subagent](/docs/en/sub-agents) that sets `model` in its frontmatter, by starting the prompt with its name or mentioning `@name`. While a `/model` choice in the dispatch input applies, the subagent's `model` isn't used, so enter `/model default` there first. If you launched with [`claude agents --model`](#dispatch-defaults), the subagent's `model` isn't used either, so run `claude agents` in your shell without `--model`.
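
With the shell option, the Opus and Sonnet example could be written as follows. A minimal sketch; the `dispatch_pair` wrapper is hypothetical.

```bash theme={null}
# Hypothetical wrapper: start two background sessions, each on its own model.
dispatch_pair() {
  claude --bg --model opus "refactor auth"
  claude --bg --model sonnet "run the test suite"
}
```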

### Permission mode, model, and effort

A background session takes its settings, provider, permission mode, model, and effort from where and how you dispatched it. The subsections below cover each source, and what persists when the supervisor restarts the session.

#### Settings and provider

A background session reads its [settings](/docs/en/settings) from the directory it runs in, the same as if you had started `claude` there with the [configuration flags it carried over](#what-carries-over-when-you-background). This includes [`env` values](/docs/en/settings-reference#env) in project settings, so an `ANTHROPIC_MODEL` or provider variable set there applies to every background session in that directory.

A background session also runs with the `PATH` of the shell you dispatched it from, so the commands it runs find the same tools your terminal does. It keeps that shell's cloud provider selection too, such as `CLAUDE_CODE_USE_BEDROCK` or `CLAUDE_CODE_USE_VERTEX`, along with its `ANTHROPIC_DEFAULT_*_MODEL` aliases and any [`CLAUDE_CODE_EXTRA_BODY`](/docs/en/env-vars) override you exported there.

#### LLM gateway

If you route Claude Code through an [LLM gateway](/docs/en/llm-gateway), put the gateway variables in a settings file's `env` block rather than exporting them in your shell. Background sessions then read them with the rest of their settings. [Set in a settings file](/docs/en/llm-gateway-connect#set-in-a-settings-file) shows the block and which settings file to use for the credential.
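
As a rough illustration of the shape, this sketch prints an `env` block that sets only the gateway URL and leaves the credential out. The `gateway_settings` helper and the example URL are hypothetical.

```bash theme={null}
# Hypothetical helper: print a settings fragment that points at gateway URL $1.
# It prints rather than writes, so an existing settings file isn't overwritten.
gateway_settings() {
  cat <<EOF
{
  "env": {
    "ANTHROPIC_BASE_URL": "$1"
  }
}
EOF
}

gateway_settings "https://gateway.example.com"  # placeholder URL
```

Merge the printed `env` entry into your settings file by hand.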

If you export a gateway `ANTHROPIC_BASE_URL` only in your shell instead, it reaches a background session only when the [supervisor](#the-supervisor-process) was itself started from a shell that exported the same gateway. The `ANTHROPIC_CUSTOM_HEADERS` and credential you exported with it follow the same rule. Even then, they reach the session only in these cases:

* You background your own session with `←` or `/background`
* You dispatch a session into the directory you're in
* You wake a stopped session in the directory you're in by attaching or replying to it
* You restart a session in the directory you're in with [`claude respawn`](#manage-sessions-from-the-shell)

Claude Code also forwards a gateway that sits in front of a cloud provider. If the shell you dispatch from selects the provider and exports its gateway endpoint with its auth-bypass flag, Claude Code forwards the endpoint-and-flag pair to the session under the conditions that apply to `ANTHROPIC_BASE_URL`, together with `ANTHROPIC_CUSTOM_HEADERS`. For example, if you export `CLAUDE_CODE_USE_VERTEX=1` with `ANTHROPIC_VERTEX_BASE_URL` and `CLAUDE_CODE_SKIP_VERTEX_AUTH=1`, Claude Code forwards that endpoint and flag.
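
The Vertex example might be scripted like this. It's a sketch that sets only the three variables named here and assumes any other provider configuration is already in place; the function name is hypothetical.

```bash theme={null}
# Hypothetical helper: dispatch prompt $2 through the Vertex gateway at URL $1.
# The ( ) body runs in a subshell, so the exports don't leak into your shell.
dispatch_via_vertex_gateway() (
  export CLAUDE_CODE_USE_VERTEX=1          # select the provider
  export ANTHROPIC_VERTEX_BASE_URL="$1"    # gateway endpoint
  export CLAUDE_CODE_SKIP_VERTEX_AUTH=1    # auth-bypass flag
  claude --bg "$2"
)
```

The supervisor condition still applies: if it was already started from a shell without this gateway, the endpoint and flag aren't forwarded.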

Claude Code applies a forwarded gateway to that session's running process only and never writes it to disk.

#### Permission mode

The permission mode a background session starts in depends on how it was started:

* **Backgrounded with `/bg` or `←`**: Claude Code keeps the [permission mode](/docs/en/permissions) the session was in, so a session you switched to `acceptEdits` or `auto` stays in that mode after detaching
* **Dispatched from `claude agents` started in a shell, or with `claude --bg`**: the new session starts the way a new `claude` session in that directory would, unless you dispatched it from an agent view you opened with [dispatch defaults](#dispatch-defaults). [Which permission mode a session starts in](/docs/en/permission-modes#which-mode-a-session-starts-in) lists the order

For a session you dispatch from an agent view opened with `←`, Claude Code takes the permission mode from the first of these that applies:

1. The target directory's [`permissions.defaultMode`](/docs/en/settings-reference#permissions-defaultmode). `auto` and `bypassPermissions` [take effect only from managed settings, a `--settings` file, or `~/.claude/settings.json`](/docs/en/settings-reference#permissions-defaultmode). Claude Code refuses a `defaultMode` from the project's `.claude/settings.json` or `.claude/settings.local.json` that selects a more permissive mode than the session you came from was in.

   For example, if you dispatch from a plan-mode session into a directory whose `.claude/settings.json` sets `defaultMode` to `acceptEdits`, the new session starts in plan mode. If you move that `defaultMode` to `~/.claude/settings.json`, the new session starts in `acceptEdits` mode.

2. The permission mode of the session you came from.

   If that session was in `bypassPermissions` mode, the new session can start in Manual mode instead, with the notice `Bypass permissions was requested at launch and ignored`. That happens when your acceptance of the bypass disclaimer is only in `.claude/settings.local.json` or a `--settings` file. Continue in Manual mode, or [add that acceptance to `~/.claude/settings.json`](/docs/en/permission-modes#bypass-permissions-ignored-in-a-background-session).

From least to most permissive, the order is plan, then Manual and `dontAsk`, then `acceptEdits` and `auto`, then `bypassPermissions`. `acceptEdits` and `auto` each count as more permissive than the other.
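
The ordering and the project-level rule can be sketched together. This models the behavior described here rather than Claude Code's implementation: it covers only a `defaultMode` from the project's settings files and leaves out the fallback from `bypassPermissions` to Manual mode. The function names are hypothetical.

```bash theme={null}
# Rank each mode from least to most permissive ("default" is Manual mode).
rank() {
  case $1 in
    plan) echo 0 ;;
    default | dontAsk) echo 1 ;;
    acceptEdits | auto) echo 2 ;;
    bypassPermissions) echo 3 ;;
  esac
}

# Succeeds when mode $1 counts as more permissive than mode $2.
more_permissive() {
  a=$(rank "$1"); b=$(rank "$2")
  # acceptEdits and auto share a rank, but each outranks the other.
  [ "$a" -gt "$b" ] || { [ "$a" -eq 2 ] && [ "$b" -eq 2 ] && [ "$1" != "$2" ]; }
}

# $1: project defaultMode (may be empty). $2: mode of the session you came from.
dispatch_mode() {
  case $1 in
    # Unset, or a value that doesn't take effect from project settings.
    "" | auto | bypassPermissions) echo "$2"; return ;;
  esac
  if more_permissive "$1" "$2"; then echo "$2"; else echo "$1"; fi
}

dispatch_mode acceptEdits plan   # plan
dispatch_mode plan acceptEdits   # plan
dispatch_mode acceptEdits auto   # auto
```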

#### Dispatch defaults

To set defaults for every session you dispatch from agent view, pass any of `--permission-mode`, `--model`, `--effort`, or `--agent` when opening it:

```bash theme={null}
claude agents --permission-mode plan --model opus --effort high
```

`--effort` here accepts the same values as the [top-level `--effort` flag](/docs/en/cli-reference#cli-flags), including `ultracode`.

`--agent` sets the [subagent](/docs/en/sub-agents) used when a dispatch prompt doesn't name one, either with `@name` or as the first word. It defaults to the [`agent` setting](/docs/en/settings-reference#agent) if one is set, otherwise the built-in catch-all `claude` agent. Naming a subagent in the dispatch input overrides both.

`claude agents` also accepts `--dangerously-skip-permissions` as shorthand for `--permission-mode bypassPermissions`, and `--allow-dangerously-skip-permissions` to make `bypassPermissions` available in each dispatched session's `Shift+Tab` cycle without starting in that mode. Both match the [top-level CLI flags](/docs/en/cli-reference).

Pass `--restricted` to start every session you dispatch from the view in [restricted mode](/docs/en/cli-reference#cli-flags), as if each were launched with the top-level `--restricted` flag. Requires Claude Code v2.1.248 or later.

A background session started in `bypassPermissions` mode needs your [acceptance of the bypass disclaimer](/docs/en/permission-modes#skip-all-checks-with-bypasspermissions-mode) on record, since that mode lets a session you aren't watching act without approval. Passing `--dangerously-skip-permissions` or `--permission-mode bypassPermissions` to `claude agents` shows the same disclaimer when you haven't accepted it before, and accepting applies `bypassPermissions` to the sessions you launch from the view. Passing `--allow-dangerously-skip-permissions` shows the same disclaimer too, and accepting makes `bypassPermissions` available in the `Shift+Tab` cycle of those sessions without starting them in it.
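
If you reuse the same dispatch defaults, you can wrap them in shell functions. In this sketch, the function names and the `code-reviewer` subagent are hypothetical; replace the subagent with one you've configured.

```bash theme={null}
# Hypothetical wrapper: dispatched sessions start in plan mode and use
# code-reviewer (a placeholder name) unless the prompt names another subagent.
agents_review() {
  claude agents --permission-mode plan --agent code-reviewer "$@"
}

# Hypothetical wrapper: sessions start in acceptEdits, and bypassPermissions
# is available in their Shift+Tab cycle once you accept the disclaimer.
agents_edit() {
  claude agents --permission-mode acceptEdits --allow-dangerously-skip-permissions "$@"
}
```

Extra arguments pass through, so `agents_review --model opus` adds a model default to the view.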

#### What persists across restarts

The permission mode, model, and effort you chose for a background session, along with the [configuration flags it carries](#what-carries-over-when-you-background), all persist when the supervisor later [stops and restarts](#the-supervisor-process) its process. A model or effort you changed mid-session with `/model` or `/effort` is kept too.

If the session took its effort from your settings rather than from `--effort` or `/effort`, Claude Code reads your settings again each time it starts a process for the session. The saved effort is the [`effortLevel`](/docs/en/settings-reference#effortlevel) key or a [`modelSettings`](/docs/en/settings-reference#modelsettings) entry. After you edit it in `settings.json`, the change reaches sessions you background with `←` or `/bg`, including their later restarts.
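
One way to change the saved effort from the shell is sketched here. It assumes `jq` is installed, the settings file already exists, and your effort lives in `effortLevel` rather than a `modelSettings` entry. The function name is hypothetical.

```bash theme={null}
# Hypothetical helper: set effortLevel and keep every other key in the file.
# Assumes jq is installed and the settings file exists.
set_saved_effort() {
  local level=$1 file=${2:-$HOME/.claude/settings.json} updated
  # Build the new JSON first so a jq error leaves the file untouched.
  updated=$(jq --arg level "$level" '.effortLevel = $level' "$file") || return 1
  printf '%s\n' "$updated" > "$file"
}
```

For example, `set_saved_effort high` updates `~/.claude/settings.json`.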

Claude Code also keeps a name you set with [`/rename`](/docs/en/commands) or `Ctrl+R` across that restart, so you can still run [`claude --resume <name>`](/docs/en/sessions#name-your-sessions) to reach the session.

A prompt you stashed with [`Ctrl+S`](/docs/en/interactive-mode#general-controls) while attached is kept with the session too. Reopen the session after its process was stopped or restarted, and press `Ctrl+S` to restore the stashed text. Pasted content in the stash doesn't survive the restart.

### Settings, plugins, and MCP servers

Agent view accepts the same configuration flags as `claude` for loading settings, plugins, MCP servers, and additional directories. Agent view applies `--settings`, `--setting-sources`, and `--plugin-dir` to itself and passes every configuration flag through to the sessions you dispatch from it, so a plugin or MCP server you load this way is available in those sessions.

| Flag | Effect |
| :- | :- |
| [`--settings <file-or-json>`](/docs/en/settings) | Override settings for agent view and dispatched sessions |
| [`--setting-sources <sources>`](/docs/en/cli-reference#cli-flags) | Load only the named settings sources, in agent view and dispatched sessions |
| [`--add-dir <path>`](/docs/en/permissions#additional-directories-grant-file-access-not-configuration) | Grant file access to an additional directory |
| [`--plugin-dir <path>`](/docs/en/plugins/create#load-a-directory-or-archive-for-one-session) | Load a plugin from a local directory |
| [`--mcp-config <file-or-json>`](/docs/en/mcp) | Load MCP servers from a config file or JSON string |
| `--strict-mcp-config` | Skip the MCP servers configured in places such as `.mcp.json`, and load the ones you pass with `--mcp-config`. See [Exclusive control with managed-mcp.json](/docs/en/managed-mcp#exclusive-control-with-managed-mcp-json) for what the flag does under a managed MCP file |

Repeat `--add-dir`, `--plugin-dir`, or `--mcp-config` once per value. `claude agents` doesn't support the space-separated form, such as `--add-dir a b c`.

You can place `--settings`, `--setting-sources`, and `--plugin-dir` before or after `agents`. Keep `--add-dir` and `--mcp-config` after `agents`: if you place either before `agents`, [`claude agents --json`](#manage-sessions-from-the-shell) fails with an `unknown option` error.

The following example opens agent view with a settings override and one extra directory:

```bash theme={null}
claude agents --settings ./ci-settings.json --add-dir ../shared-lib
```

`--settings` accepts a file path or an inline JSON string. A file path must point to an existing file; Claude Code exits with a `Settings file not found` error if it doesn't.
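
When a script has a list of directories, it needs to emit one `--add-dir` per value. This sketch does that and passes an inline `--settings` string; the function name and the `effortLevel` value are example choices.

```bash theme={null}
# Hypothetical helper: open agent view with access to every directory passed in.
agents_with_dirs() {
  local args=() dir
  for dir in "$@"; do
    # Repeat the flag, because the space-separated form isn't supported.
    args+=(--add-dir "$dir")
  done
  # --add-dir stays after "agents". The inline JSON is an example override.
  claude agents --settings '{"effortLevel":"high"}' "${args[@]}"
}
```

For example, `agents_with_dirs ../shared-lib ../docs` expands to `--add-dir ../shared-lib --add-dir ../docs`.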

## Manage sessions from the shell

Every background session has a short ID you can use from the shell. The ID is printed when you start a session with `claude --bg`, and each session's ID is its directory name under `~/.claude/jobs/`. These commands are useful for scripting or when you don't want to open agent view.

| Command | Purpose |
| :- | :- |
| `claude agents` | Open agent view |
| `claude agents --cwd <path>` | Open agent view scoped to sessions started under `<path>` |
| `claude agents --json` | Print sessions as a JSON array and exit. See [List sessions as JSON](#list-sessions-as-json) |
| `claude attach <id\|name>` | Attach to a session in this terminal |
| `claude logs <id\|name>` | Print the session's recent output |
| `claude stop <id>` | Stop a session. Also accepts `claude kill` |
| `claude respawn <id>` | Restart a session, running or stopped, for example to pick up an updated Claude Code binary. A session that has a saved conversation resumes it |
| `claude respawn --all` | Restart running sessions, for example to move them onto an updated Claude Code binary |
| `claude rm <id>` | Remove a session from the list, along with a worktree Claude created for it when that's safe to delete. If Claude Code refuses to delete the session because of its worktree, see [Delete a session after Claude Code refuses](#delete-a-session-after-claude-code-refuses). The conversation transcript stays on your local machine and remains available through `claude --resume` |
| `claude rm <id> --discard-unpushed <commit>@<worktree-id>` | Try again to delete a session and discard its worktree, after Claude Code refused because of unpushed commits. Copy the command from the `claude rm` message that offers it; see [Worktree has commits that are not pushed anywhere](/docs/en/errors#worktree-has-commits-that-are-not-pushed-anywhere). Requires v2.1.260 or later |
| `claude rm <id> --force-remove-worktree <worktree-id>` | Try again to delete a session and remove its worktree directory anyway, after Claude Code refused because it couldn't remove the worktree. Copy the command from the `claude rm` message that offers it; see [Resolve a `Worktree not removed` message](#resolve-a-worktree-not-removed-message). Requires v2.1.268 or later |
| `claude daemon status` | Print the [supervisor's](#the-supervisor-process) state, version, socket directory, and worker count |
| `claude daemon logs` | Follow the supervisor's log file, [`~/.claude/daemon.log`](#where-state-is-stored), printing new lines as they arrive until you press `Ctrl+C` |
| `claude daemon stop --any` | Stop the supervisor process and the background sessions it hosts. Pass `--keep-workers` to leave background sessions running for [the next supervisor](#the-supervisor-process) to reconnect to. The next `claude agents` or `claude --bg` starts a fresh supervisor |

`claude attach` and `claude logs` can take part of a session's name in place of the ID, as in `claude logs "auth refactor"`. `claude attach` opens a session by name only while its process is running, so pass the ID instead to restart a stopped session. Passing a name requires Claude Code v2.1.290 or later.
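
To reach a stopped session when you only remember its name, you can look up its ID first. This sketch assumes `jq` is installed and that the session appears in `claude agents --json --all`. The function name is hypothetical, and it matches the full name rather than part of it.

```bash theme={null}
# Hypothetical helper: resolve an exact session name to its short ID, then attach.
# Assumes jq is installed.
attach_by_name() {
  local id
  # Only background sessions have an id; take the first match.
  id=$(claude agents --json --all |
    jq -r --arg name "$1" '[.[] | select(.id != null and .name == $name)][0].id // empty')
  if [ -z "$id" ]; then
    echo "No background session named: $1" >&2
    return 1
  fi
  claude attach "$id"
}
```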

### List sessions as JSON

`claude agents --json` prints these sessions as a JSON array and exits:

* Sessions with a running process. If you share `~/.claude` between several machines or containers, a running session [can be missing](/docs/en/claude-directory#cleaned-up-automatically).
* Background sessions in the `working` or `blocked` state that have no running process.

Add `--all` to also include completed background sessions, and `--cwd <path>` to limit the list to sessions started under that directory.

Each entry describes one session:

| Field | Present | Description |
| :- | :- | :- |
| `cwd`, `kind`, `startedAt` | Always | The working directory, `interactive` or `background`, and the start time in Unix milliseconds |
| `id` | Background sessions | Short ID, usable with `claude attach`, `claude logs`, and `claude stop` |
| `state` | Background sessions | One of `working`, `blocked`, `done`, `failed`, or `stopped`. See [Read session state from a script](#read-session-state-from-a-script) for what each value means |
| `pid`, `status` | While the process is alive | Process ID and one of `busy`, `waiting`, or `idle` |
| `waitingFor` | When `status` is `waiting` | What the session is blocked on: `permission prompt` for an approval, `input needed` for a question from Claude or an MCP server's input request, `sandbox request`, `worker request`, or `dialog open` |
| `sessionId`, `name` | When set | `sessionId` is the full session UUID, usable with [`claude --resume`](/docs/en/sessions). For an interactive session you haven't named, `name` is [one that Claude Code assigns](/docs/en/sessions#name-your-sessions) |
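
Because several fields are optional, a script should supply fallbacks for them. This minimal sketch, which assumes `jq` is installed, prints one tab-separated line per session. The function name and the `-` placeholder are hypothetical.

```bash theme={null}
# Hypothetical helper: print id, kind, state, status, start time, and cwd.
# Assumes jq is installed. "-" marks a field the entry doesn't include.
list_sessions() {
  claude agents --json "$@" | jq -r '
    .[] | [
      (.id // "-"),
      .kind,
      (.state // "-"),
      (.status // "-"),
      (.startedAt / 1000 | floor | todate),  # milliseconds to UTC ISO 8601
      .cwd
    ] | @tsv'
}
```

Arguments pass through, so `list_sessions --all --cwd .` includes completed sessions started under the current directory.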

### Read session state from a script

`claude agents --json` is the supported way to read session state from outside Claude Code, for example from a status bar, a scheduler, or another Claude session that supervises background work. Poll `claude agents --json --all`, which keeps listing sessions whose process has exited, and read each entry's `state`, `status`, and `waitingFor`.

| `state` | What it means |
| :- | :- |
| `working` | A turn is running, or the session is between steps of work it drives on its own, such as a [`/loop`](/docs/en/scheduled-tasks) iteration or a wait on CI. `status` tells you whether its process is `busy` right now |
| `blocked` | The session is waiting on you: a question it asked, a permission or sandbox decision, an error only you can clear such as an expired login, or its first prompt if you started it without one. When the wait is an open prompt in a live process, `waitingFor` names it |
| `done` | The last turn finished what you asked for and the session is ready for your next prompt, whether or not its process is still alive |
| `failed`, `stopped` | The task ended with an error, or the session was stopped |

A session that finished its turn and is waiting for your next instruction reads `done`, not `blocked`. `blocked` always means the session needs something from you before it can continue.
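
A polling loop built on these states might look like the following sketch. It assumes `jq` is installed; the function name and the 10-second default interval are example choices.

```bash theme={null}
# Hypothetical helper: wait until a session leaves the working state, then print
# its state, followed by waitingFor when that field is present.
wait_for_session() {
  local id=$1 interval=${2:-10} result
  while true; do
    result=$(claude agents --json --all | jq -r --arg id "$id" \
      '.[] | select(.id == $id) | [.state, (.waitingFor // empty)] | join(": ")')
    case $result in
      working*) sleep "$interval" ;;
      "") echo "Session $id is not listed" >&2; return 1 ;;
      *) echo "$result"; return 0 ;;
    esac
  done
}
```

A session running a `/loop` reads `working` between iterations, so add a timeout if you wait on one.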

The files under `~/.claude/jobs/<id>/` are not a stable interface. If a session or another program writes to the `state`, `detail`, `tempo`, or `needs` fields, Claude Code replaces those values on the next update.

If you want a session to report progress in its own words, have it write a file of its own, for example under `$CLAUDE_JOB_DIR/tmp`, instead of editing `state.json`.
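
This sketch pairs a writer that runs inside the session with a reader that runs outside it. The function names and the `progress.txt` file name are hypothetical.

```bash theme={null}
# Hypothetical writer, run inside the background session.
report_progress() {
  local dir="${CLAUDE_JOB_DIR:?not a background session}/tmp"
  mkdir -p "$dir"
  # Write then rename, so a reader never sees a half-written line.
  printf '%s\n' "$*" > "$dir/progress.txt.$$" && mv "$dir/progress.txt.$$" "$dir/progress.txt"
}

# Hypothetical reader, run from any shell with the session's short ID.
read_progress() {
  cat "${CLAUDE_CONFIG_DIR:-$HOME/.claude}/jobs/$1/tmp/progress.txt"
}
```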

## How background sessions are hosted

Claude Code treats every session listed in agent view as a background session, whether or not you're currently attached to it. By contrast, a session started by running `claude` directly is tied to that terminal and ends when it closes, unless you [send it to the background](#from-inside-a-session).

To check which kind of session you're in, run [`/status`](/docs/en/commands). The `Session kind` row reads `background job · attached` or `background job · unattended` in a background session, depending on whether a terminal is attached, and `interactive` in any other session.

### The supervisor process

The supervisor is a background service that runs your background sessions so they keep working after you close agent view or your terminal. Claude Code starts it the first time you background a session or open agent view.

Each session is its own Claude Code process under the supervisor, and what happens to that process depends on the session's state:

* **Working, paused on a permission prompt or other dialog, or attached**: the process keeps running. A running subagent, workflow, monitor, or [MCP task](/docs/en/mcp#exit-clear-or-resume-while-an-mcp-task-runs) counts as working, and so does a pending [session-scoped scheduled task](/docs/en/scheduled-tasks), such as a `/loop` wakeup.
* **Finished or waiting for your next message, and unattached for an hour or more**: the supervisor can stop the process to free resources. The conversation stays on disk, and the next time you attach or reply, the session resumes where it left off. Pin a session with `Ctrl+T` to keep its process running.
* **Exited unexpectedly while the supervisor is running**: the supervisor can restart the process. If you `kill` a session that you backgrounded with `←` or `/background`, the supervisor doesn't restart it. To restart a session yourself, select its row and press `Enter`.
* **After an auto-update**: the supervisor restarts itself onto the new version and moves idle sessions over in the background.
* **The supervisor itself stops**, for example because its process was ended from outside Claude Code: on macOS and Linux, your sessions stop unless a new supervisor connects within about a minute. To start one, run `claude agents` in your shell. If that minute has already passed, see [Keep sessions running after the supervisor stops](#keep-sessions-running-after-the-supervisor-stops).

When a session's process stops or restarts, the background shell commands and background subagents Claude started in it carry over to its next process. A dynamic workflow [continues only when Claude relaunches it](#dynamic-workflows-when-you-background). Running monitors stop with the process, and so do shell commands that a subagent started.

To stop carried-over commands and subagents, [delete the session](#what-deleting-a-session-removes). To have a session's process stop the commands it started instead of carrying them over, set [`CLAUDE_CODE_DISABLE_BG_EXIT_HANDOFF`](/docs/en/env-vars#variables) to `1`.
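
One way to set the variable for the sessions you dispatch is an inline `--settings` value. This sketch assumes that a settings `env` block passed this way reaches those sessions' processes; the function name is hypothetical.

```bash theme={null}
# Hypothetical wrapper. Assumption: the env block in --settings reaches
# the processes of sessions dispatched from this view.
agents_no_handoff() {
  claude agents --settings '{"env":{"CLAUDE_CODE_DISABLE_BG_EXIT_HANDOFF":"1"}}' "$@"
}
```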

The supervisor and its sessions authenticate with the same stored credentials as your interactive sessions. For which settings and shell variables reach a session, including `PATH`, see [Settings and provider](#settings-and-provider). For gateway endpoints, see [LLM gateway](#llm-gateway).

#### Keep sessions running after the supervisor stops

If agent view prints this notice as it exits, no [supervisor](#the-supervisor-process) is running:

```text theme={null}
Background sessions still running will stop in about a minute. Run 'claude agents' to keep them.
```

Run `claude agents` in your shell within that minute to start a new supervisor and keep your sessions running.

If the minute passes first, the sessions stop, but their saved conversations stay on disk. To restart a session from its saved conversation, [attach](#attach-to-a-session) or [reply](#peek-and-reply) to it, as described under [Sessions show as failed or stopped after shutdown](#sessions-show-as-failed-after-shutdown).

### Where state is stored

Session state is stored under your Claude Code config directory. If you set [`CLAUDE_CONFIG_DIR`](/docs/en/env-vars), the supervisor uses that directory instead of `~/.claude` and runs as a separate instance with its own sessions.

| Path | Contents |
| :- | :- |
| `~/.claude/daemon.log` | Supervisor log |
| `~/.claude/daemon/roster.json` | List of running background sessions, used to reconnect after a restart |
| `~/.claude/jobs/<id>/state.json` | Per-session state shown in agent view. Read it through [`claude agents --json`](#read-session-state-from-a-script) instead of parsing the file |
| `~/.claude/jobs/<id>/tmp/` | Per-session scratch directory. Claude's `Write` and `Edit` calls here don't prompt for permission. Removed when the session is deleted |
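
To keep a second, separate set of sessions, you can point every command at another config directory. In this sketch, the function name and the `~/.claude-work` path are hypothetical, and the new directory may need its own `/login`.

```bash theme={null}
# Hypothetical wrapper: run claude against a separate config directory,
# which gets its own supervisor and sessions. The path is an example.
claude_work() {
  CLAUDE_CONFIG_DIR="$HOME/.claude-work" claude "$@"
}
```

Use the wrapper for every command that targets that instance, such as `claude_work agents` and `claude_work daemon status`.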

Each background session has the `CLAUDE_JOB_DIR` environment variable set to its `~/.claude/jobs/<id>` directory, so shell commands the session runs can write temporary files to `$CLAUDE_JOB_DIR/tmp` without colliding with parallel sessions.
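
A script that runs in both background and interactive sessions can use the job directory when it's set and fall back to the system temp directory otherwise. This is a minimal sketch; the function name and the `build` prefix are hypothetical.

```bash theme={null}
# Hypothetical helper: create a unique scratch directory and print its path.
make_scratch_dir() {
  local base
  if [ -n "${CLAUDE_JOB_DIR:-}" ]; then
    base="$CLAUDE_JOB_DIR/tmp"  # removed when the session is deleted
  else
    base="${TMPDIR:-/tmp}"      # not a background session
  fi
  mkdir -p "$base"
  mktemp -d "$base/build.XXXXXX"
}
```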

To inspect this state without reading the files directly, run `claude daemon status`. It reports whether the supervisor is reachable, its process ID and version, the socket directory, and how many background sessions are live.

The command also warns when the running supervisor is on a different version than the `claude` you invoked, which happens after an update the supervisor hasn't restarted into yet. The warning shows both versions and tells you to run `claude daemon stop --any` to pick up the new version.

### Turn off agent view

To turn off background agents and agent view entirely, set the `disableAgentView` [setting](/docs/en/settings) to `true` or set the `CLAUDE_CODE_DISABLE_AGENT_VIEW` environment variable. Administrators can enforce this through [managed settings](/docs/en/managed-settings).
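
As a sketch, the following function sets the setting in an existing settings file. It assumes `jq` is installed, and the function name is hypothetical.

```bash theme={null}
# Hypothetical helper: set disableAgentView to true and keep the other keys.
# Assumes jq is installed and the settings file exists.
disable_agent_view() {
  local file=${1:-$HOME/.claude/settings.json} updated
  updated=$(jq '.disableAgentView = true' "$file") || return 1
  printf '%s\n' "$updated" > "$file"
}
```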

## Troubleshooting

### `claude agents` lists subagents instead of opening agent view

If `claude agents` prints a count followed by your configured subagents and then exits, agent view is unavailable in your environment. Run `claude update` to install the latest version.

If agent view still doesn't open after updating, check whether it has been [turned off](#turn-off-agent-view) by a setting or environment variable.

### Agent view opens with no sessions

Before you dispatch your first session, agent view has no session list to show. Instead, it shows the empty section headers with a description under each, plus a one-line explanation above the input. Type a prompt in the input at the bottom and press `Enter` to dispatch your first session.

### Backgrounding shows a `Background this session?` dialog

If a `Background this session?` dialog appears when you press `←`, the session has in-flight background work that would stop or be interrupted:

* **Work that can't move**: some work, such as a running [monitor](/docs/en/tools-reference#monitor-tool), can't carry over to the background session. The dialog names the background work Claude Code would stop and, separately, counts the tasks that carry over.
* **A workflow with running subagents**: a [dynamic workflow](/docs/en/workflows) still has subagents running. Those subagents stop if you background anyway, and the dialog says how many. They start over from the beginning when Claude [relaunches the workflow in the background session](#dynamic-workflows-when-you-background).
* **Automatic artifact replies**: Claude is [replying to comments on an artifact on its own](/docs/en/artifacts#let-claude-reply-to-comments-on-its-own). Those replies stop if you background anyway.

Run `/tasks` to see everything that's running, then confirm to background anyway or choose `Stay` to let the work finish first. See [What carries over when you background](#what-carries-over-when-you-background) for which kinds of work carry over and which Claude Code stops.

### The conversation says a background agent `was carried into this session and not resumed`

This notice names a background [subagent](/docs/en/sub-agents) that isn't running in this session.

Claude sees the notice and replies on its own. If you still need that subagent's work after reading Claude's reply, ask Claude for it.

### Prompt rejected as too short

The dispatch input expects a task description, not a conversational opener. A prompt shorter than four characters is rejected with a `Too short` hint so a stray keystroke doesn't start a session. Describe what you want the session to do, such as `investigate the flaky checkout test`.

### Sessions show as failed or stopped after shutdown

Shutting down or restarting your machine stops running background sessions. To see those sessions once the machine is back on, run `claude agents` in your shell.

After a shutdown, a session shows as `Needs input` in these cases:

* Claude had ended its turn in the background and was waiting for you to answer, fix, or retry something
* After a turn like that, you had attached and typed your answer, and Claude was still working on that answer

For any other running session, what agent view shows depends on how long ago it last made progress:

* Within 48 hours, the session shows as failed. Attach or reply to it and it restarts from its saved conversation. To pick the interrupted work back up, send it a reply asking it to continue.
* Past 48 hours, such as after the machine was off for days, the session shows as stopped with `ended while the background service was off`.

  To resume the session's saved conversation, press `Enter` on the row, then press `Enter` again when the footer offers to `resume this session`. You can also reply to the session or run `claude attach <id>`.

When [transcript cleanup](/docs/en/settings-reference#cleanupperioddays) has removed a stopped session's saved conversation, Claude Code refuses to open the row: the message says there is nothing to resume. `claude rm <id>` deletes the row, unless [Claude Code refuses](#what-deleting-a-session-removes), and `claude respawn <id>` runs its original prompt again. See [This session's saved conversation is no longer on disk](/docs/en/errors#this-sessions-saved-conversation-is-no-longer-on-disk).
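
To find the sessions a shutdown interrupted without opening agent view, you can filter the JSON listing. This sketch assumes `jq` is installed and that `--all` lists those sessions; the function name is hypothetical.

```bash theme={null}
# Hypothetical helper: print the id, state, and name of each failed or stopped session.
# Assumes jq is installed. It also lists sessions that ended for other reasons.
list_interrupted() {
  claude agents --json --all | jq -r '
    .[] | select(.state == "failed" or .state == "stopped")
    | [.id, .state, (.name // "-")] | @tsv'
}
```

Pass an ID from the first column to `claude attach` to resume that session's saved conversation.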

### Opening a session says the conversation is already open

These messages mean another Claude Code process on this machine has the stopped session's saved conversation open, so agent view and `claude attach` won't open the session:

* `Can't open — this session is running in`: another process has the conversation open, such as a `claude -p` run or a terminal where you resumed it. Continue the conversation where it's running, or exit that process or let it finish and then open the session again.
* `This conversation is already open in another running Claude session`: another background session has the conversation open. Use that session, or stop it and open this session again.

Claude Code saves a reply you typed with the refused attempt, except one prefixed with `!` or `/`, and sends it the next time the session starts.

### Opening a session says it has no saved transcript

When you open a session that you [backgrounded from another conversation](#from-inside-a-session) and that stopped before it ran a turn of its own, Claude Code resumes that conversation. If Claude Code can't find the conversation, it refuses to open the session:

* `claude attach` prints `This session has no saved transcript`.
* Agent view shows a `restart this session fresh` hint below the session list.

Press `Enter` on the same row again to restart the session with an empty conversation, or run `claude respawn <id>` from the shell.

See the [error reference](/docs/en/errors#this-session-has-no-saved-transcript) for details.

### The terminal host died or the session stopped responding

The [supervisor](#the-supervisor-process) runs each background session's terminal in its own host process. When that process dies or stops responding, Claude Code shows the reason and offers a restart; in both cases the conversation is saved and the restart resumes it. The [error reference](/docs/en/errors#terminal-host-process-died) quotes the full messages.

Claude Code never restarts a row running a [shell command](#run-a-shell-command), from `Enter` or from `claude attach`, because that would run the command again; the row's message and `claude attach` both say the command isn't run again.

### A session fails before starting with a `possibly low memory` note

When a background session's process exits before it finishes starting and the host is low on memory, the row's status names the exit and adds `possibly low memory — free some up and retry`.

> [!NOTE]
>
> The note is a hypothesis, not a confirmed cause. Claude Code adds it only when the process exited silently, without writing an error and without being stopped by a signal, and the host reported low memory at that moment. When the process did write an error before exiting, the row shows that error instead.

Free up memory on the host, then press `Enter` on the row, and press it again if [the footer asks](#opening-a-session-says-it-has-no-saved-transcript). The [supervisor](#the-supervisor-process) starts a new process for the session. When memory stays low, the supervisor also [stops idle sessions](#the-supervisor-process) to free resources on its own, and stops idle pinned sessions too if stopping the others freed nothing.

### Agent view says the background service did not respond

If attaching, peeking, or `claude logs` reports that the background service did not respond, the supervisor process has likely stalled. Stop it and let the next `claude agents` start a fresh one. To keep your background sessions running through the restart, pass `--keep-workers`:

```bash theme={null}
claude daemon stop --any --keep-workers
```

Next, run `claude agents` in your shell to start a new supervisor. On macOS and Linux, do so within about a minute of the old one ending, or the sessions [stop without a supervisor](#the-supervisor-process). If the stop command printed `stopped` but the same error returns on macOS or Linux with a Claude Code version older than v2.1.300, run `claude update`, then run both commands again.

If the stop command instead printed one of these four messages, the old process wasn't stopped. Follow the matching row, then run `claude agents`:

| Message contains | Platform | Action |
| :- | :- | :- |
| `could not be verified as the daemon, so it was not signalled` | All | Find out which program has that process ID. If it's your own supervisor, stop it; leave any other program alone. Then delete `~/.claude/daemon.lock`. |
| `is still running after SIGKILL` | macOS, Linux | Wait for the process to exit. If it never does, restart your computer. |
| `was not sent SIGKILL` | macOS, Linux | Run the stop command again. If the process remains, check it with `ps -ww -o args= -p <pid>`. If it's Claude Code started with `daemon`, it's a supervisor, so run `kill -9 <pid>`. Leave any other program alone; if `claude agents` then can't start a supervisor, delete `~/.claude/daemon.lock`. |
| `supervisor (pid=<pid>) is still running` | Windows | End the process with `taskkill /PID <pid>`. |
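
On macOS and Linux, the `ps` check can be wrapped as in this sketch. The function name is hypothetical, and the pattern looks for `daemon` in the command line, since Claude Code started with `daemon` is a supervisor. It only reports what it finds, so read the command line yourself before killing anything.

```bash theme={null}
# Hypothetical helper: describe the process behind a PID without signalling it.
describe_pid() {
  local args
  if ! args=$(ps -ww -o args= -p "$1"); then
    echo "no such process"
    return
  fi
  case $args in
    # Claude Code started with daemon is a supervisor.
    *" daemon"*) echo "possible supervisor: $args" ;;
    *) echo "other program: $args" ;;
  esac
}
```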

### A background session shows `Not logged in`

If a background session shows [`Not logged in`](/docs/en/errors#not-logged-in) while interactive sessions authenticate normally, confirm you have run `/login` or configured an API key, then stop the [supervisor](#the-supervisor-process):

```bash theme={null}
claude daemon stop --any --keep-workers
```

Within [about a minute](#the-supervisor-process) of stopping it, run `claude agents` in your shell to start a fresh supervisor. If you authenticate with an environment variable such as `CLAUDE_CODE_OAUTH_TOKEN`, run `claude agents` from a shell where the variable is set. Then run [`claude respawn <id>`](#manage-sessions-from-the-shell) to restart the session, and resend your message.
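
Running the three commands back to back keeps you inside that minute. In this sketch the function name is hypothetical, and the respawn step runs only after you leave agent view.

```bash theme={null}
# Hypothetical helper. Run it from a shell that has your auth variable, if any.
refresh_supervisor() {
  local id=$1
  claude daemon stop --any --keep-workers
  # Starts a fresh supervisor and opens agent view until you exit it.
  claude agents
  claude respawn "$id"
}
```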

### A background session shows `No LLM gateway`

If a background session shows [`No LLM gateway`](/docs/en/errors#no-llm-gateway-opened-from-another-folder), it didn't get your gateway `ANTHROPIC_BASE_URL`, so its requests fail. Claude Code withheld it because you dispatched, woke, or restarted the session from a directory other than the folder the message names.

You see the message, for example, after you dispatch into a repository with [`@<repo>`](#dispatch-to-a-specific-directory) or wake a stopped session by running `claude attach` from another directory. To give the session your gateway, pick the fix that matches where your gateway is set:

* **You exported the gateway in your terminal**: in a terminal where you've exported the gateway variables, `cd` to the folder the message names and run the message's [`claude respawn <id>`](#manage-sessions-from-the-shell) command.
  * The gateway reaches the session only when the [supervisor](#the-supervisor-process) was itself started from a shell that exported the same gateway. If the supervisor wasn't, restart it from the terminal where you ran the respawn command, as [Dispatch fails with `Could not resolve authentication method`](#dispatch-fails-with-could-not-resolve-authentication-method) describes, then run that command again.
* **You used agent view in a project whose settings set the gateway**: put `ANTHROPIC_BASE_URL` and its credential in [a settings file's `env` block](/docs/en/llm-gateway-connect#set-in-a-settings-file). Use `~/.claude/settings.json`, or `.claude/settings.local.json` in the session's own project, both of which a respawned session reads. Then run [`claude respawn <id>`](#manage-sessions-from-the-shell) in your shell from any directory to restart this session on the gateway.
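
For a gateway exported in your terminal, this sketch confirms the variable is exported before it respawns the session from the right folder. The function name is hypothetical, and it doesn't check the gateway credential or how the supervisor was started.

```bash theme={null}
# Hypothetical helper: respawn session $2 from folder $1.
# The parentheses run the body in a subshell, so cd doesn't move your shell.
respawn_on_gateway() (
  # printenv sees only exported variables, which are the ones claude inherits.
  if ! printenv ANTHROPIC_BASE_URL > /dev/null; then
    echo "ANTHROPIC_BASE_URL is not exported in this shell" >&2
    exit 1
  fi
  cd "$1" || exit 1
  claude respawn "$2"
)
```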

### Background sessions can't read Desktop, Documents, or Downloads on macOS

On macOS, the background session host runs as its own process and requests access to protected folders separately from your terminal. If a background session reports `Operation not permitted` when reading `~/Desktop`, `~/Documents`, `~/Downloads`, or another protected location, grant access in System Settings under Privacy & Security > Files and Folders, or enable Full Disk Access for the entry.

In either list, look for an entry named Claude Code, or one named for the path or file name of the `claude` binary. That file name can be a version number such as `2.1.316`. If `Operation not permitted` returns after Claude Code updates, look for a new entry, such as one named for the new version. If one is there, grant it access.

### Background sessions can't reach local-network hosts on macOS

On macOS 15 and later, a command that works in your terminal can fail with `connect: no route to host` in a background session that lacks Local Network permission. If macOS asks for permission to find devices on local networks, click **Allow**, then have that session run the command again.

### A session is slow to respond after attaching

If you see a `Session is starting` note after you attach, wait for the [supervisor](#the-supervisor-process) to restart the session's process. To keep a session responsive, [pin it](#organize-the-list) in agent view with `Ctrl+T`.

### `.claude/worktrees/` is filling up

Deleting a session in agent view removes the worktree Claude created for it, but [some worktree directories stay on disk](#what-deleting-a-session-removes). Directories git no longer recognizes don't appear in `git worktree list`, so remove those yourself.

List leftover entries with `git worktree list` in the project directory and remove each with `git worktree remove <path>`. If git refuses, see [Clean up subagent and background-session worktrees](/docs/en/worktrees#clean-up-subagent-and-background-session-worktrees).
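
To find the directories git no longer recognizes, compare the folder's contents with git's list. This sketch assumes you run it from the main checkout and that `.claude/worktrees/` sits at the repository root. The function name is hypothetical, and it only prints paths, so review each one before deleting it.

```bash theme={null}
# Hypothetical helper: print directories under .claude/worktrees/ that git doesn't list.
# Assumes .claude/worktrees/ is at the root of the main checkout.
unlisted_worktree_dirs() {
  local root known dir
  root=$(git rev-parse --show-toplevel) || return 1
  # Porcelain output has one "worktree <path>" line per registered worktree.
  known=$(git worktree list --porcelain | sed -n 's/^worktree //p')
  for dir in "$root"/.claude/worktrees/*/; do
    [ -d "$dir" ] || continue  # skip the literal pattern when nothing matches
    dir=${dir%/}
    printf '%s\n' "$known" | grep -Fxq -- "$dir" || echo "$dir"
  done
}
```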

## Limitations

Agent view is in research preview with the following limitations:

* **Rate limits apply**: background sessions consume your subscription usage the same as interactive sessions, so running ten agents in parallel uses quota roughly ten times as fast as running one.
* **Sessions are local**: background sessions run on your machine. They are preserved across sleep but stop if the machine shuts down.
* **Claude-created worktrees are deleted with the session in agent view**: commit changes before deleting a session that edited files in its own worktree. [Some worktrees stay on disk](#what-deleting-a-session-removes).
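
Before you delete a session that worked in its own worktree, you can check what exists only in that worktree. The following sketch uses plain git commands and isn't the check Claude Code runs. `worktree_report` is a hypothetical helper, and it assumes your remote-tracking branches are up to date.

```shell
# Hypothetical helper: count uncommitted paths and unpushed commits in a worktree.
# Assumption: remote-tracking branches are current (run git fetch first if unsure).
worktree_report() (
  cd "$1" || exit 1
  # One line per modified, staged, or untracked path.
  uncommitted=$(git status --porcelain | wc -l | tr -d ' ')
  # Commits reachable from HEAD that no remote-tracking branch contains.
  unpushed=$(git rev-list --count HEAD --not --remotes)
  printf 'uncommitted=%s unpushed=%s\n' "$uncommitted" "$unpushed"
)
```

Pass the worktree's path, as shown by `git worktree list`. If either count is above zero, commit or push that work before deleting the session. In a repository with no remote, every commit counts as unpushed.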

## Related resources

For other ways to run Claude in parallel, and for passing findings between the sessions you run, see:

* [Run agents in parallel](/docs/en/agents): compare agent view with subagents, agent teams, and worktrees
* [Cross-session messaging](/docs/en/cross-session-messaging): have your sessions pass findings to each other
* [Agent teams](/docs/en/agent-teams): coordinate multiple sessions that message each other
* [Use Claude Code in the cloud](/docs/en/claude-code-on-the-web): run sessions in a managed cloud environment instead of locally
* [Projects](/docs/en/claude-projects): have Claude coordinate parallel cloud sessions from one conversation and tell you which need you

## Version history

Agent view has evolved quickly during research preview. If you are on an older Claude Code version, some behavior on this page may differ; in particular, `claude agents` rejects flags it doesn't yet support with an `unknown option` error. The table below lists when each flag and behavior was added.
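
To check whether your installation includes a given change, compare your version with the one listed for it. This is a minimal sketch, assuming three-part numeric versions. `version_at_least` is a hypothetical helper, not part of Claude Code.

```shell
# Hypothetical helper: succeed when version $1 is the same as or newer than version $2.
# Assumption: both are three-part numeric versions, with an optional leading "v".
version_at_least() (
  have=${1#v}
  need=${2#v}
  # Sort each dot-separated field numerically, so 2.1.99 sorts before 2.1.205.
  lowest=$(printf '%s\n%s\n' "$have" "$need" | sort -t. -k1,1n -k2,2n -k3,3n | head -n 1)
  [ "$lowest" = "$need" ]
)
```

Assuming the first word of the `claude --version` output is the version number, `version_at_least "$(claude --version | awk '{print $1}')" v2.1.290` succeeds when your version is v2.1.290 or later.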

| Version | Change |
| - | - |
| v2.1.337 | You can open agent view with one press of `←` right after you empty the prompt or move through prompt history. Before this release, you pressed it a second time to confirm. |
| v2.1.331 | A [`/ship` or `/steward` watch](/docs/en/ship-command-troubleshooting#a-session-setting-blocks-a-watch) doesn't start in a background session. Before this release, one could start there. |
| v2.1.331 | [`/background`](#send-the-session-to-the-background) doesn't move a session to the background while a `/ship` or `/steward` watch is on. Before this release, the session moved and the watch ended. |
| v2.1.323 | In agent view's input, [`Ctrl+Y`](#keyboard-shortcuts) restores cleared text. |
| v2.1.299 | [`/effort` and `/fast` in the dispatch input](#set-the-model-effort-and-fast-mode) set the effort level and fast mode for the sessions you dispatch next. `/model`, `/effort`, or `/fast` typed with no value opens a picker. |
| v2.1.299 | Claude Code [reads `--bg` and `--background` as the flag](#from-your-shell) only before any bare `--` separator and outside another flag's value, and refuses an ambiguous position instead of guessing. Before this release, a prompt or reply of `--bg` or `--background` to a background session could be taken for the flag. That could start new background sessions over and over instead of delivering the text. |
| v2.1.296 | A prompt or `!` shell command that you enter [as the session moves to the background](#switch-sessions-without-leaving-the-terminal) is stopped or left unsent, and its text is kept in prompt history. Before this release, the response or command kept running where you could no longer see it, and a prompt sent right after `←` could run a second time unseen. A prompt typed while `SessionStart` hooks were still running was lost: not sent, and not in prompt history. |
| v2.1.295 | `Ctrl+C` at the idle prompt of an [attached background session](#attach-to-a-session) leaves the pending wakeup of a [self-paced `/loop`](/docs/en/scheduled-tasks#let-claude-choose-the-interval) alone, so pressing it twice detaches and the loop keeps running. `Esc` at that prompt [stops the self-paced loop](/docs/en/scheduled-tasks#stop-a-loop) and shows a `Pending wakeup cancelled` notice. Before this release, the first `Ctrl+C` could end a self-paced loop without saying so, and `Esc` didn't stop one that had moved to the background with the session. |
| v2.1.295 | On macOS and Linux, when `claude agents` exits while no [supervisor](#keep-sessions-running-after-the-supervisor-stops) is running, it doesn't start a new one on its own. Running sessions then stop about a minute later unless you run `claude agents` again, and agent view can print a notice saying so as it exits. Before this release, the exiting `claude agents` started a new supervisor. |
| v2.1.295 | On macOS with the native installer, background sessions that restart together after an update run their host processes from the same `~/.local/share/claude/ClaudeCode.app` folder. Before this release, those processes could run from the binary's own path instead. macOS can list that path as a separate entry, so the [folder-access prompts](#background-sessions-can’t-read-desktop-documents-or-downloads-on-macos) could come back after an update. |
| v2.1.290 | [`claude attach` and `claude logs`](#manage-sessions-from-the-shell) can take part of a session's name in place of the ID. |
| v2.1.290 | `/model`, `/effort`, `/rename`, and `/usage` sent as a [peek reply](#peek-and-reply) to a working session run right away. |
| v2.1.290 | A [peek reply](#peek-and-reply) that can't be delivered is no longer saved for the next restart when it starts with `/`, or when it answers a question with predefined choices while the session's process is running. |
| v2.1.288 | `Ctrl+F` finds sessions by name, and `Alt+↑` / `Alt+↓` jump between group headers. These shortcuts and `Ctrl+R` can be [rebound](/docs/en/keybindings#agents-actions). |
| v2.1.287 | The [`n:<text>` filter](#filter-sessions) finds sessions by name or first prompt. While any filter is active, groups you collapsed expand to show their matches and the first match is selected, so `Enter` opens it. |
| v2.1.287 | A command sent as a [peek reply](#peek-and-reply) runs when the session's current turn ends, including the commands that run as soon as you type them at a session's own prompt. A reply that is exactly `/stop` stops the session at once. |
| v2.1.281 | A [`--setting-sources`](/docs/en/cli-reference#cli-flags) restriction [carries over](#what-carries-over-when-you-background) to a session you background with `←` or `/bg` and to the sessions you dispatch from agent view. Before this release, the spawned session loaded every settings source. |
| v2.1.281 | `claude --bg`, and the commands that restart a session, check workspace trust for the session's directory first. From a terminal in that directory, [the trust dialog appears](#from-your-shell) if you haven't accepted it; where no dialog can appear, such as in a script, the command exits with a [`Workspace not trusted`](/docs/en/errors#workspace-not-trusted-when-dispatching-a-background-session) error. |
| v2.1.274 | After an auto-update, an agent view you've been away from for about an hour can relaunch itself onto the new build. When it does, it keeps the [dispatch defaults](#dispatch-defaults) you opened it with: `--model`, `--effort`, `--permission-mode`, `--allow-dangerously-skip-permissions`, and `--agent`. Before this release, the relaunched view kept only `--cwd` and configuration flags such as `--settings` and `--mcp-config`, so sessions you dispatched afterward started without those defaults. |
| v2.1.274 | When a [delete is refused](#what-deleting-a-session-removes) because git or your `WorktreeRemove` hook couldn't remove the worktree, a checked-out submodule doesn't block the offer to delete again and remove the directory anyway, as long as Claude Code verifies that the submodule has no uncommitted changes to tracked files. Uncommitted work inside a checked-out submodule counts as uncommitted changes, and the message names the submodule. Before this release, any submodule checkout in the worktree blocked the offer, with a message saying the worktree contains a nested repository. |
| v2.1.268 | When a [delete is refused](#what-deleting-a-session-removes) because git or your `WorktreeRemove` hook couldn't remove the worktree, the message names the cause, including how a hook ended and the start of its stderr. For a linked worktree under the repository's `.claude/worktrees/` with no uncommitted changes to tracked files, no nested repository inside it, and no other session's record naming it, deleting the session again removes the directory anyway, from agent view or with `claude rm <id> --force-remove-worktree <worktree-id>`. Before this release, the row showed only `worktree could not be removed (WorktreeRemove hook failed)` or git's error, the hook's stderr went only to the debug log, and deleting again was refused the same way. |
| v2.1.268 | After the first `←` shows `Press ← again to open agents`, or `Press ← again to go back to agents` in an attached session, [the first press that comes at least a second later switches](#switch-sessions-without-leaving-the-terminal), even when quicker presses in between were ignored. Before this release, each ignored press restarted the wait, so pressing `←` again at a steady pace didn't switch until you paused for over a second. |
| v2.1.260 | When you [background a session](#from-inside-a-session), your other sessions' [agent listing](/docs/en/cross-session-messaging#see-which-sessions-claude-can-reach) shows the conversation once, as its background session, and their messages to it no longer reach the terminal you moved it from. Before this release, that terminal could stay listed as a second interactive session under the conversation's name, and a session that had messaged the conversation before the move kept delivering to that terminal. |
| v2.1.260 | When a [delete is refused over unpushed commits](#what-deleting-a-session-removes), the message names the worktree's branch and how many commits are unpushed, and deleting the session again discards the worktree and its commits. Before this release, the refusal said only `worktree has commits that are not pushed anywhere`, deleting again was refused the same way, and deleting the session required pushing the commits or removing the worktree by hand. |
| v2.1.257 | `←` [detaches from an attached session while the `/btw` overlay is open](#attach-to-a-session), even mid-answer, and the overlay reopens when you next attach. Before this release, `←` didn't detach while the overlay was open. |
| v2.1.257 | When you run [`claude --resume <session-id> --bg`](#from-your-shell), Claude Code continues that session under its own ID, or starts a copy under a new ID and prints a `note:` line explaining why. `--continue`, a bare `--resume`, and `--resume` with a name or path start a copy with the same note. Before this release, `--resume` with `--bg` always started a copy under a new ID and said nothing. |
| v2.1.257 | When you dispatch a session from an agent view you opened with `←`, Claude Code starts it in [the permission mode the target directory configures](#permission-mode) through `permissions.defaultMode`. When the directory doesn't set one, the permission mode of the session you came from applies. Before this release, the dispatched session always started in the permission mode of the session you came from, overriding it. |
| v2.1.257 | `Ctrl+S`, `Ctrl+T`, and `Ctrl+G` in agent view [follow your `keybindings.json`](#keyboard-shortcuts): `Ctrl+S` and `Ctrl+T` through the `Agents` context's `agents:switchView` and `agents:togglePin` actions, and `Ctrl+G` through the `Chat` context's `chat:externalEditor` binding. Before this release, agent view ignored `keybindings.json` and these keys were fixed. |
| v2.1.257 | Starting the [background service](#the-supervisor-process) recovers from two failure causes. On a macOS npm installation, a start during a self-update [waits for the install](/docs/en/errors#eacces-when-starting-a-background-session) instead of running the placeholder that npm lays down while replacing the binary. On Windows, a stale `daemon.lock` written before the machine last booted, or whose recorded process ID now belongs to a different process, is replaced. Before this release, the macOS start failed with `Error: claude native binary not installed.` during the install window, and the Windows lock made every start fail with [`exited before it became reachable`](/docs/en/errors#background-service-exited-before-it-became-reachable) until you deleted `~/.claude/daemon.lock`. |
| v2.1.257 | When you open or dispatch a background session while another Claude Code process is downloading an npm update, Claude Code [keeps waiting up to two minutes](/docs/en/errors#eacces-when-starting-a-background-session) while the install runs, then fails saying `Claude Code is being updated by npm on this machine`. Before this release, the wait stopped at ten seconds, so the open failed with `Couldn't start the background service` while the download was still running. |
| v2.1.257 | A background session holding a [cross-session message](/docs/en/cross-session-messaging#control-inbound-messages) for your approval shows `approve message from` on its `Needs input` row, with the sender's address and the name the sender claims. Before this release, the row moved to `Needs input` but kept its previous text, so nothing in `claude agents` named the waiting message or its sender. |
| v2.1.257 | A prompt stashed with `Ctrl+S` inside an opened background session [is kept with the session](#what-persists-across-restarts), so `Ctrl+S` restores it after the session's process is stopped and started again. Before this release, the stash lived only in the running process and was lost when the session went idle long enough for its process to stop, or when it was stopped and then reopened. |
| v2.1.251 | In a background session that hasn't [moved into a worktree](#how-file-edits-are-isolated), Claude and the subagents it spawns can edit files inside a linked git worktree. |
| v2.1.251 | Claude Code forwards a cloud provider gateway exported in the shell you dispatch from, such as `ANTHROPIC_VERTEX_BASE_URL` or `ANTHROPIC_BEDROCK_BASE_URL` with its auth-bypass flag, to [the session's worker](#llm-gateway) under the same conditions as `ANTHROPIC_BASE_URL`. Before this release, if you backgrounded or dispatched from a shell authenticated only through such a gateway, every request the session made failed, because the endpoint and flag were dropped from its environment. |
| v2.1.251 | When a background session starts while another Claude Code process is refreshing a [plugin marketplace](/docs/en/plugins/overview), such as a sibling session running the [marketplace auto-update](/docs/en/plugins/install#keep-plugins-updated), Claude Code keeps that marketplace's plugins available. Before this release, such a session could start without any of that marketplace's skills, agents, hooks, and MCP servers and stay that way for its whole run. |
| v2.1.248 | `Shift+Enter` in the [dispatch input](#keyboard-shortcuts) inserts a newline, matching the main prompt, and `Ctrl+Enter` dispatches and attaches immediately in terminals where the `?` overlay lists `ctrl+enter to start and open`. Before this release, `Shift+Enter` dispatched and attached. |
| v2.1.248 | [Deleting a session](#what-deleting-a-session-removes) succeeds when the worktree's commits are already on the local copy of your `origin` remote's default branch and your main checkout has that branch checked out; before this release, the delete was refused with `has commits that are not pushed anywhere`. |
| v2.1.248 | A session backgrounded with `←` or `/background` holds the [`git worktree lock`](/docs/en/worktrees#clean-up-subagent-and-background-session-worktrees) on its worktree while it runs; before this release, backgrounding released the lock, and cleanup or `git worktree remove` could remove the worktree under the running session. |
| v2.1.248 | A background session that wasn't waiting on your input and is found dead more than 48 hours after its last activity, such as after the machine was off for days, [shows as stopped](#sessions-show-as-failed-after-shutdown) with `ended while the background service was off`, and `Enter` on it asks before resuming its saved conversation. Before this release, such a session reappeared as a fresh failure sorted to the top of the list, and a single `Enter` pulled the weeks-old conversation into the foreground. |
| v2.1.248 | Opening a stopped row whose conversation [you resumed in another terminal](#opening-a-session-says-the-conversation-is-already-open) is refused with `Can't open — this session is running in another terminal`, and the row shows `Open in a terminal` instead of appearing under `Working`. Before this release, opening the row started a second process writing to the same conversation. |
| v2.1.248 | A background session waiting on a permission decision while a `PermissionRequest` or `PreToolUse` hook printed an invalid answer [names the hook event and the schema error on its row](#peek-and-reply). Before this release, the row showed only the pending request. |
| v2.1.248 | On Windows, `claude agents` responds to the keyboard when launched in a terminal tab that an earlier program left in win32-input-mode. Before this release, Claude Code didn't decode the key records such a tab sends. |
| v2.1.247 | On Linux and WSL, a session [whose terminal host process died](#the-terminal-host-died-or-the-session-stopped-responding) fails within seconds with the reason. An open that produces no output ends after about ten seconds with a restart offer, and `Enter` on the row restarts the session with its conversation; `claude attach <id>` reports the cause and exits. Before this release, opening such a session showed `opening… · esc to cancel` indefinitely and `claude attach <id>` waited without reporting an error. |
| v2.1.246 | On an npm installation, when the [background service](#the-supervisor-process) fails to start while `npm install -g @anthropic-ai/claude-code` is replacing the binary, Claude Code waits up to ten seconds for the install to finish and retries before reporting [`EACCES: permission denied`](/docs/en/errors#eacces-when-starting-a-background-session). |
| v2.1.246 | When the [background service](#the-supervisor-process) process dies after printing an error, Claude Code reports the failure and [quotes the service's first error line](/docs/en/errors#background-service-exited-before-it-became-reachable). |
| v2.1.246 | If your machine sleeps while the [background service](#the-supervisor-process) is starting, Claude Code retries the start once instead of failing. |
| v2.1.246 | Claude Code waits about two minutes instead of 45 seconds for a newly started [background service](#the-supervisor-process) that is alive but slow to accept connections. |
| v2.1.246 | The [background service](#the-supervisor-process) starts from your home directory, so on macOS and Linux a starting directory that was deleted or moved no longer blocks the start. |
| v2.1.246 | `/fork` [copies the full conversation](#copy-the-session-with-%2Ffork) from a session that itself started as a copy and hasn't recorded a new prompt since: a `/fork` copy you attached to, a session reattached after `←` or `/background` moved it to the background, or a session started with `claude --resume <id> --fork-session`. Before this release, if you ran `/fork` in such a session before sending it a new prompt, Claude Code printed the normal confirmation but started the copy with an empty conversation. Moving such a session to the background with `←` or `/background` lost the conversation the same way. |
| v2.1.246 | When you open a session you just dispatched while its worker process is still starting, such as by pressing `Enter` on its row, Claude Code waits for the process and then attaches. Before this release, if you pressed `Enter` while the process was still starting, Claude Code could stop the session with [`Session <id> was stopped while the respawn was in flight`](/docs/en/errors#session-was-stopped-while-the-respawn-was-in-flight). |
| v2.1.246 | When you [background](#from-inside-a-session) a named session, Claude Code lists it once. Before this release, the terminal you pressed `←` in could appear in `claude agents --json` as a second session under the same name. |
| v2.1.246 | When you [background](#from-inside-a-session) a named conversation again, Claude Code can number the new row's name, such as `my-session (2)`, with the existing row keeping its name. Before this release, Claude Code added another row under the identical name. |
| v2.1.239 | With [vim editor mode](/docs/en/interactive-mode#vim-editor-mode) on, pressing `Esc` in agent view's input switches from INSERT to NORMAL mode and keeps your text, matching the main prompt. Before this release, `Esc` cleared the input. |
| v2.1.233 | For a session linked to a GitLab merge request, Claude Code writes the row's label in GitLab's `!1234` reference syntax. You can also paste the merge request's URL into the [dispatch input](#filter-sessions) to select that session. Before this release, the label rendered as `#1234`, and a pasted merge request URL matched a session only when its first prompt contained the URL. |
| v2.1.227 | [Deleting a session](#what-deleting-a-session-removes) keeps the session and its worktree while another live Claude Code session is running inside that worktree directory. Agent view shows `not deleted` on the row and the reason in the footer, and `claude rm` prints `kept <id>` with the reason, which names the other session's process ID. Before this release, deleting the session removed the worktree while the other session was still working in it. |
| v2.1.225 | `claude agents` in a directory you haven't trusted shows the same [workspace trust dialog](/docs/en/permissions#project-allow-rules-and-workspace-trust) that `claude` shows on startup, before agent view opens. Accepting saves trust for that workspace; declining exits without opening agent view. Before this release, `claude agents` opened without asking, so sessions you dispatched from it ran in a directory you'd never been asked to trust. |
| v2.1.225 | With the list grouped by directory, hovering the mouse over a row highlights it without changing the [dispatch target](#dispatch-to-a-specific-directory); selecting a row with the arrow keys or a click still changes the target. Before this release, moving the mouse over a session in another project silently changed the directory the next dispatched session started in. |
| v2.1.221 | `/status` shows a `Session kind` row: `background job · attached` or `background job · unattended` in a background session, depending on whether a terminal is attached, and `interactive` in any other session. Before this release, `/status` didn't report the session kind. |
| v2.1.221 | `/fork`: Claude Code instructs [the copy](#from-inside-a-session) to isolate its work from the original session's: the copy creates a worktree of its own before making code changes, stays out of the original session's worktree, and bases a new branch on the original's branch when its task builds on that work. See the linked section for the exact conditions. Before this release, the copy received no isolation instruction and could end up editing the worktree or checkout the original session was still working in. |
| v2.1.221 | With [vim editor mode](/docs/en/interactive-mode#vim-editor-mode) on, pressing `←` right after undoing the prompt back to empty with `u` asks for the same confirmation as deleting the text or moving through prompt history, and switches only on the second press; before this release the press switched immediately. |
| v2.1.219 | With [vim editor mode](/docs/en/interactive-mode#vim-editor-mode) on, pressing `←` on an empty prompt opens agent view from NORMAL mode as well as INSERT, and the footer's `←` hint shows in NORMAL mode; before this release the gesture and hint were INSERT-only, and in NORMAL mode `←` on an empty prompt did nothing. |
| v2.1.219 | Typing into the input while Claude Code waits to background the session cancels the switch with `Backgrounding cancelled — you have unsent text in the input. Send it or clear it, then press ← again.` so a typed draft isn't lost. |
| v2.1.218 | Pressing `←` within two seconds of a deletion that emptied the prompt, or of moving through prompt history, shows `Press ← again to open agents`, or `Press ← again to go back to agents` in an attached session, and switches only on a second press at least a second later; before this release the press switched immediately. |
| v2.1.218 | A `←` that arrives inside pasted or scripted input no longer triggers the switch to agent view. |
| v2.1.218 | Backgrounding a foreground session with `←` shows `Your conversation moved to the background` above the list, and `Esc` at the root of agent view returns to that conversation instead of exiting to the shell, with double `Ctrl+C` remaining the exit; if the conversation can't be reopened, Claude Code exits and prints a `claude --resume` command for it. |
| v2.1.218 | On Windows, a `←` pressed within about half a second of attaching shows `Ambiguous ←, press again to detach` and detaches on the second press. |
| v2.1.217 | The pull request badge on a session's row renders as a hyperlink even when Claude Code can't detect terminal hyperlink support, for example over SSH or tmux; set [`FORCE_HYPERLINK=0`](/docs/en/env-vars) to render it as plain text. Before this release, the badge rendered as plain text when support wasn't detected. |
| v2.1.216 | `/fork`: the [confirmation](#from-inside-a-session) is one line, showing the copy's state, the name of its agent-view row, and its session ID for `claude attach`, ending with `runs in the origin tree` or `edits this checkout` only when the copy runs in the main working tree or edits the checkout you have open. Clicking the name backgrounds this session and opens agent view in the copy's session. The confirmation no longer restates the copy's inherited permission mode; earlier versions printed a multi-line confirmation with no clickable name. |
| v2.1.216 | Needs input: `/install-github-app` and the `/mcp` settings list, run while nobody is attached, show the session under `Needs input` with a row naming the command, and attaching and re-running the command continues; from v2.1.208 through v2.1.215 they were refused outright in that state. |
| v2.1.216 | `--agent` restore: resuming or restarting a [backgrounded `--agent` session](#from-your-shell) restores the agent's system prompt and tool restrictions, searching the session's own directory for the agent first, when its workspace is trusted; a session whose agent no longer exists continues with the default tools and system prompt and opens with a visible warning, instead of silently reverting to the default agent. |
| v2.1.216 | `Ctrl+X`: pressing it twice deletes a session even when the stop attempt fails, instead of a failed stop cancelling the pending delete, and a deleted session whose worker process had died no longer reappears on the next refresh. |
| v2.1.216 | Worktree deletion: a session whose worktree directory belongs to no git repository can be deleted; before this release every attempt to delete such a session was refused. A directory that's already gone clears immediately. The agent view double-press removes a directory that still has files, running your `WorktreeRemove` hook for a hook-created directory, unless another session's records also name it. `claude rm` keeps such a directory whenever files remain. |
| v2.1.214 | A session backgrounded with `←` or `/background` and left idle with nothing running has its process stopped like any other idle session, instead of keeping its process and the background service running indefinitely. |
| v2.1.214 | A completed session can be removed with `claude rm` or from agent view after the background service has gone idle. Before this release, every attempt was refused. |
| v2.1.214 | A session that entered a worktree after being dispatched from a directory that isn't a git repository, such as a multi-repo workspace folder, can be deleted from agent view when the worktree itself belongs to a git repository. The cleanup is resolved from the worktree instead of the directory the session was dispatched from. Before this release, every attempt was refused. |
| v2.1.214 | Reopening a stopped session restores its saved conversation even when a folder in the transcript store can't be read. |
| v2.1.213 | `/install-github-app`, the [`/mcp`](/docs/en/mcp) settings list, and MCP authentication actions work in a background session while a terminal is attached, and are refused only when nobody is attached, with a message telling you to attach and run the command again; from v2.1.208 through v2.1.212 they were refused even with a terminal attached. |
| v2.1.212 | [`/fork` in an interactive session](#from-inside-a-session) copies the conversation into a new background session while the original keeps running; the earlier forked-subagent behavior of `/fork` moved to `/subtask`. With [agent view turned off](#turn-off-agent-view), `/fork` keeps the forked-subagent behavior. |
| v2.1.212 | [Typing a bare `/resume` in agent view](#bring-back-a-past-session) opens a picker of past sessions of the repository you opened agent view from. |
| v2.1.211 | Waking a stopped session by attaching or replying from the directory it runs in forwards your shell's gateway `ANTHROPIC_BASE_URL` again, under the same conditions as a fresh dispatch, so a session authenticated through a gateway `ANTHROPIC_AUTH_TOKEN` resumes on the gateway instead of reporting `Not logged in`. Attaching to a stopped session that was backgrounded from another conversation before its first response finished is refused with `This session has no saved transcript` instead of silently starting a blank conversation under the same session id; opening the same row from agent view showed the refusal in the footer. Ending the process of a `←` or `/background` session from outside Claude Code marks it stopped instead of the supervisor restarting it, a stop already recorded on disk is honored unless a reply you sent is still waiting to be delivered, a session restarted after a crash is told it was restarted, and a restarted `←` or `/background` session doesn't resume an interrupted response older than about an hour. A session-naming reply that answers or refuses the prompt instead of labeling it, such as for a prompt that's mostly a link, is discarded and the row keeps a name taken from the prompt text. Deleting a session whose worktree git no longer recognizes succeeds, leaving the worktree directory on disk and naming its path, instead of every attempt being refused. A refused delete shows the reason on the session's row, including the underlying git error when the worktree couldn't be removed, instead of the row silently reappearing. |
| v2.1.210 | `claude attach` waits while the background service is starting or reconnecting instead of failing with a `job not found` or `still starting` error, reports a session that finished during the attach as exited, and applies a terminal resize made during a slow attach when the attach completes. |
| v2.1.210 | The prompt footer's `←` needs-input count appears on every provider, including third-party providers that previously showed the plain `← for agents` form. |
| v2.1.210 | Backgrounding a session with `←` carries Claude's task list to the background session instead of dropping it. |
| v2.1.210 | The row you pressed `←` from keeps a bold, undimmed name after the selection moves. |
| v2.1.210 | `claude agents --effort` accepts `ultracode` instead of silently dropping it. |
| v2.1.208 | Attaching to a session whose process has stopped shows the last screenful of its transcript while the process starts, instead of only a `Session is starting` note. |
| v2.1.208 | A reply that can't be delivered because the background service is unreachable or the send fails is saved and sent as the session's next prompt when its process starts again; before this release, a reply sent while the background service was unreachable was discarded. |
| v2.1.208 | A process whose own binary was replaced by an update can still start the supervisor, from the installed `claude` launcher or the newest version on disk, instead of failing until Claude Code was restarted. |
| v2.1.208 | A supervisor running an older version never restarts an idle session started by a newer version onto its own older binary. |
| v2.1.208 | Deleting a session removes its worktree even after the session moved the worktree onto a different branch. When the worktree has commits that aren't pushed anywhere or another session claims it, the delete keeps both the worktree and the session row instead of destroying the commits or orphaning the worktree. |
| v2.1.208 | `/install-github-app` and the `/mcp` settings list and its authentication actions are refused in a background session with a message naming the alternative; in v2.1.208 only, the `/model` picker was refused the same way and a typed `/model <name>` switched that session only instead of also saving your default model. |
| v2.1.207 | The peek panel opens with the sentence the row truncates, such as the exact question for a session that's waiting on you, and shows how long a blocked session has been waiting as a single `waiting 3m` line instead of prefixing the same timestamp to the status sentence and the question. Pasting the same text again in the dispatch input expands the collapsed `[Pasted text #N]` placeholder instead of adding a second one. A background session named by accepting a plan shows that name on its row. A background session that moved into a worktree keeps its conversation when its process is restarted from agent view. |
| v2.1.206 | Row summaries fill the row's remaining width and truncate only at the terminal's right edge instead of at 64 columns. After the supervisor restarts into a new Claude Code version, it restarts the remaining idle background sessions onto that version in the background instead of restarting only a few per minute. Deleting a session with `Ctrl+X` or `claude rm` also clears it from the supervisor's session list, so the row no longer reappears after a supervisor restart. A `CLAUDE_CODE_EXTRA_BODY` request-body override exported in the dispatching shell reaches background sessions instead of being ignored. |
| v2.1.205 | The prompt footer's `←` hint in a regular `claude` session counts the background agents waiting on you, such as `← 2 agents`. Row summaries show the session's own one-line report, truncated at 64 columns, instead of a raw tool invocation or a `done/total` count; directory-grouped rows open with a colored state word. The peek panel opens with the full status sentence and, for a session waiting on you, its exact question above the reply input. Sessions that use `gh` to edit, comment on, close, or mark a pull request ready are linked to it, not only sessions that create or check out a pull request. A push links a pull request even when the local branch name doesn't match, and a pull request is linked even when the output of the command that created it exceeded the inline limit. A turn with no readable text keeps the session's previous state instead of flipping it back to `Working`. `claude attach` waits up to about 60 seconds for a session that's restarting, with a status line naming why, instead of failing. |
| v2.1.203 | When the supervisor shares the dispatching shell's gateway environment, a gateway `ANTHROPIC_BASE_URL` exported in that shell reaches the sessions dispatched from it into that same directory; previously the URL was dropped while the API key exported alongside it was kept. The dispatching shell's `PATH` is applied to each session's worker. Pressing `←` while subagents are running waits for them instead of restarting them after ten seconds. The empty list always shows the section headers with a description under each. Typing `@` in the dispatch input also lists the launch repository's registered git worktrees that live inside its directory tree. An effort inherited from the `effortLevel` setting follows later edits to that setting instead of being fixed at dispatch. Opening a stopped session whose conversation is already open in another running session is refused with a message instead of failing the row. A command that isn't available in agent view leaves the typed text in the input. A `WorktreeCreate` hook that fails outside a git repository no longer blocks the session from editing files. |
| v2.1.202 | A name set with `/rename` or `Ctrl+R` on a background session persists when the supervisor stops and restarts its process, instead of reverting to the name the session was dispatched with. |
| v2.1.200 | An older Claude Code version that rewrites the session list in `roster.json` preserves fields written by a newer version, matching the existing `state.json` guarantee, so sessions started by the newer version keep accepting input after the supervisor restarts. When you open a session that has stopped responding, the supervisor restarts its process and the session continues the interrupted response from where it left off. Agent view applies a `--plugin-dir` flag placed after `agents` both to dispatched sessions and to its own subagent and skill autocomplete in the dispatch input. |
| v2.1.199 | A background session whose process exits before it finishes starting on a low-memory host shows `possibly low memory — free some up and retry` in its row status instead of only the bare exit reason. Backgrounding a session with `←` or `/background` carries its `/color` over to the new row. |
| v2.1.198 | Agent view sends a notification through `preferredNotifChannel` when a background session needs input, finishes, or fails, and fires the `Notification` hook with the `agent_needs_input` or `agent_completed` type. `←` and `/exit` inside `claude attach <id>` return to agent view instead of exiting to the shell; `Ctrl+Z` returns to the shell. |
| v2.1.198 | When a background session that isolated its work in a worktree finishes, it commits, pushes its own isolated branch (never `main` or `master`), and opens a draft pull request instead of asking first. |
| v2.1.198 | `/login` runs in agent view and opens the sign-in dialog. The `Background work is running` exit dialog offers `Move to background and exit`. The exit handoff also covers background subagents, which resume from their transcript on the next wake instead of being reported as failed. `claude --bg` combined with `-p` or `--print` is rejected with an error. |
| v2.1.196 | A single `←` press backgrounds a foreground session; earlier versions required two presses, with a footer hint and a confirm. `--dangerously-skip-permissions` passed to `claude agents` shows the bypass disclaimer instead of being silently dropped. Interactive sessions you never named carry a default name such as `my-app-3f` in session listings and `claude agents --json`. Background shell commands survive the session's process being stopped, restarted, or updated, including on Windows; set `CLAUDE_CODE_DISABLE_BG_EXIT_HANDOFF=1` to turn the handoff off. A transcript misread as empty on restart is renamed with an `.orphaned-` suffix instead of deleted. |
| v2.1.195 | In-flight background work carries over when you background a session on Windows too. The `Completed` group fills the remaining vertical space and the header compacts on short terminals. An older Claude Code version no longer drops newer sessions' `state.json` fields or hides those sessions from `claude agents`. Attaching to a stopped session switches immediately instead of showing a blank screen for up to five seconds. A supervisor that can't accept connections exits and releases its lock on its own. |
| v2.1.191 | `claude --bg` with an `--agent` name that doesn't match any of your subagents fails the launch: the session exits immediately with an `--agent '<name>' not found` error instead of running with the default agent. |
| v2.1.174 | Background sessions no longer inherit gateway endpoint variables such as `ANTHROPIC_BASE_URL` from the supervisor's launch shell; the supervisor supplies a fresh credential snapshot to pre-warmed workers, fixing spurious `Could not resolve authentication method` errors. |
| v2.1.172 | `/model` in the dispatch input sets a session-scoped dispatch model override. |
| v2.1.161 | Row summaries show a `done/total` count for parallel work items; the peek panel names the longest-running parallel work item. |
| v2.1.157 | `claude agents` accepts `--agent`; dispatched sessions honor the `agent` setting. |
| v2.1.145 | Voice dictation works in the peek-panel reply input and the dispatch input. |
| v2.1.143 | The `worktree.bgIsolation` setting is available; `claude agents` accepts `--allow-dangerously-skip-permissions`. |
| v2.1.142 | `claude agents` accepts `--permission-mode`, `--model`, `--effort`, `--dangerously-skip-permissions`, `--settings`, `--add-dir`, `--plugin-dir`, `--mcp-config`, and `--strict-mcp-config`. |
| v2.1.141 | `claude agents` accepts `--cwd` to scope the list to one project. |
| v2.1.139 | Agent view introduced as a research preview. |
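
If a script launches `claude agents` on machines with different Claude Code versions, it can check a flag against the release that introduced it. The following is a minimal sketch: the flag-to-version pairs come from the table above, while the three helper functions are hypothetical and not part of Claude Code. It also assumes that `claude --version` prints a plain `major.minor.patch` number as its first word.

```bash
# Hypothetical helper: print the release in which `claude agents` began accepting a flag.
# Returns non-zero for flags the version history doesn't list.
min_version_for_flag() {
  case "$1" in
    --cwd) echo 2.1.141 ;;
    --permission-mode|--model|--effort|--dangerously-skip-permissions) echo 2.1.142 ;;
    --settings|--add-dir|--plugin-dir|--mcp-config|--strict-mcp-config) echo 2.1.142 ;;
    --allow-dangerously-skip-permissions) echo 2.1.143 ;;
    --agent) echo 2.1.157 ;;
    *) return 1 ;;
  esac
}

# Hypothetical helper: succeed when version $1 is greater than or equal to version $2.
# Each dot-separated field is sorted numerically, so 2.1.99 comes before 2.1.142.
version_at_least() {
  lowest=$(printf '%s\n%s\n' "$1" "$2" | sort -t. -k1,1n -k2,2n -k3,3n | head -n 1)
  [ "$lowest" = "$2" ]
}

# Hypothetical helper: succeed when installed version $1 accepts flag $2.
supports_agents_flag() {
  min=$(min_version_for_flag "$2") || return 1
  version_at_least "$1" "$min"
}

# Report on the local install, if there is one.
if command -v claude >/dev/null 2>&1; then
  # Assumption: the first word of `claude --version` is the version number.
  installed=$(claude --version | awk '{print $1}')
  for flag in --cwd --model --agent; do
    if supports_agents_flag "$installed" "$flag"; then
      printf '%s: accepted by %s\n' "$flag" "$installed"
    else
      printf '%s: needs a newer version than %s\n' "$flag" "$installed"
    fi
  done
fi
```

The check only covers whether a flag is accepted. Some flags changed behavior in later releases: `--effort` accepts `ultracode` from v2.1.210, and `--dangerously-skip-permissions` shows the bypass disclaimer from v2.1.196, so a script that depends on those behaviors would compare against the later version instead.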