# Run agents in parallel
Source: https://code.claude.com/docs/en/agents

Compare the ways Claude Code can take on multiple tasks at once: subagents, agent view, agent teams, dynamic workflows, and projects.

Claude Code has five ways to work on several tasks at once: [subagents](/docs/en/sub-agents), [agent view](/docs/en/agent-view), [agent teams](/docs/en/agent-teams), [dynamic workflows](/docs/en/workflows), and [projects](/docs/en/claude-projects). They differ in how involved you stay, from steering each conversation yourself to letting Claude coordinate a group of workers, and in whether the work runs on your machine or in the cloud.

| Approach | What it gives you | Use it when |
| :- | :- | :- |
| [Subagents](/docs/en/sub-agents) | Delegated workers inside one session that do a side task in their own context and return a summary | A side task would flood your main conversation with search results, logs, or file contents you won't reference again |
| [Agent view](/docs/en/agent-view) | One screen to dispatch and monitor sessions running in the background, opened with `claude agents`. Research preview | You have several independent tasks and want to hand them off, check status at a glance, and step in only when one needs you |
| [Agent teams](/docs/en/agent-teams) | Multiple coordinated sessions with a shared task list and inter-agent messaging, managed by a lead. Experimental and disabled by default | You want Claude to split a project into pieces, assign them, and keep the workers in sync |
| [Projects](/docs/en/claude-projects) | One ongoing conversation at claude.ai/code or in the desktop app. Claude starts parallel sessions called threads, gives each one the project's instructions, and shows you which ones need you. Threads run in the cloud, or on your computer through Remote Control when you ask. Public beta on Pro, Max, Ultra, Team, and Enterprise | The work spans many tasks over days or weeks, should keep running when your machine is off, and you'd rather describe it once than dispatch and track each session |
| [Dynamic workflows](/docs/en/workflows) | A script that runs many subagents and cross-checks their results, for work too big to coordinate one turn at a time or that needs more than a single pass | A job outgrows a handful of subagents, or you want findings verified against each other: a codebase-wide audit, a 500-file migration, cross-checked research, or a plan drafted from several angles |

In every approach the workers are Claude sessions. To involve a different tool, expose it to Claude as an [MCP server](/docs/en/mcp).
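
To illustrate the fan-out and cross-check pattern behind dynamic workflows, here is a minimal sketch in plain Python. It doesn't use the workflow scripting API: `cross_checked`, the stub workers, and their findings are all hypothetical, and quorum voting is just one possible way to verify results against each other.

```python
from collections import Counter
from concurrent.futures import ThreadPoolExecutor


def cross_checked(task, workers, quorum=2):
    """Hypothetical helper: run workers in parallel, then split findings by agreement."""
    # Fan out: every worker gets the same task and returns a set of findings.
    with ThreadPoolExecutor(max_workers=len(workers)) as pool:
        reports = list(pool.map(lambda worker: worker(task), workers))

    # Cross-check (assumed technique): count how many workers reported each finding.
    votes = Counter(finding for report in reports for finding in report)
    confirmed = {finding for finding, count in votes.items() if count >= quorum}
    return confirmed, set(votes) - confirmed


# Stub workers with made-up findings stand in for Claude subagents.
workers = [
    lambda task: {"race in cache", "unused import"},
    lambda task: {"race in cache"},
    lambda task: {"race in cache", "unused import", "slow loop"},
]

confirmed, unconfirmed = cross_checked("audit src/", workers)
print(sorted(confirmed))    # ['race in cache', 'unused import']
print(sorted(unconfirmed))  # ['slow loop']
```

Returning the unconfirmed findings instead of discarding them leaves room for a second pass that checks only the disputed items.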

Three more tools support parallel work without being separate approaches of their own:

* [Worktrees](/docs/en/worktrees) give each session a separate git checkout, so parallel sessions each edit their own copy of the files. Use them for sessions you run yourself. A session you dispatch from agent view [moves into a worktree of its own before it edits files](/docs/en/agent-view#how-file-edits-are-isolated), and subagents you spawn can each get one too.
* [Cross-session messaging](/docs/en/cross-session-messaging) lets Claude list and message your other Claude Code sessions on this machine, on another machine, or [in the cloud](/docs/en/claude-code-on-the-web), so sessions you run yourself can pass findings and status to each other.
* [`/batch`](/docs/en/commands) is a [skill](/docs/en/skills) that has Claude split one large change across 5 to 30 worktree-isolated subagents. It's a packaged use of subagents and worktrees, not a separate coordination style.
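
For sessions you run yourself, worktree isolation comes down to one checkout and one branch per task. The sketch below builds that with plain `git worktree add` rather than Claude Code's own worktree handling. The helper names, the `task/<name>` branch scheme, the sibling-directory layout, and the example paths are assumptions.

```python
import subprocess
from pathlib import Path


def worktree_command(repo, task):
    """Hypothetical helper: build the git command that creates one task's checkout."""
    repo = Path(repo).resolve()  # absolute, so `git -C` doesn't reinterpret the path
    checkout = repo.parent / f"{repo.name}-{task}"  # assumed layout: next to the repo
    branch = f"task/{task}"  # assumed branch naming scheme
    return ["git", "-C", str(repo), "worktree", "add", "-b", branch, str(checkout)]


def create_worktrees(repo, tasks):
    """Run the command for each task; check=True stops at the first git error."""
    for task in tasks:
        subprocess.run(worktree_command(repo, task), check=True)


# Dry run with hypothetical names: print the commands without executing them.
for name in ("auth", "billing"):
    print(" ".join(worktree_command("/src/app", name)))
```

After calling `create_worktrees`, you could start `claude` in each new directory so the sessions never write to the same working copy, then clean up with `git worktree remove` once each branch is merged.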

A few other features let Claude work without you driving each step, but they solve a different problem from splitting work across agents:

* A [background bash command](/docs/en/interactive-mode#background-bash-commands) runs one shell command without blocking the conversation. It doesn't spawn an agent.
* A [forked subagent](/docs/en/sub-agents#fork-the-current-conversation) inherits your full conversation context instead of starting fresh. It's a way to spawn a subagent, not a separate surface.
  * Start one with `/subtask`. Claude can also spawn one itself when [fork mode](/docs/en/sub-agents#turn-fork-mode-on-or-off) is on.
  * To copy the whole session into a new [background session](/docs/en/agent-view#from-inside-a-session) that runs alongside the original, use `/fork`.
  * With [agent view turned off](/docs/en/agent-view#turn-off-agent-view), `/fork` starts a forked subagent instead and `/subtask` isn't available.
* A [cloud scheduled task](/docs/en/routines) runs a session on a schedule in the cloud, not in parallel on your machine.
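
Because `/fork` changes meaning with the agent view setting, it can help to see the forking rules as a lookup. In this sketch, `fork_command` and the goal names are hypothetical, and the helper returns `None` for any combination that isn't in its table.

```python
def fork_command(goal, agent_view_enabled):
    """Hypothetical helper: return the slash command for a forking goal, or None."""
    commands = {
        # (goal, agent view enabled) -> command
        ("forked_subagent", True): "/subtask",
        ("background_copy", True): "/fork",
        ("forked_subagent", False): "/fork",  # /subtask isn't available here
    }
    return commands.get((goal, agent_view_enabled))


print(fork_command("forked_subagent", True))   # /subtask
print(fork_command("forked_subagent", False))  # /fork
```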

> [!NOTE]
>
> Running several sessions or subagents at once multiplies token usage. See [Costs](/docs/en/costs) for usage and rate limit details.
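
One reason usage grows is that each worker has its own context and may load the same background material again. The rough model below shows that effect only. The function names and token counts are made up, and it ignores prompt caching, coordination messages, and context that is resent on each turn, so treat it as intuition rather than a billing estimate.

```python
def single_session_tokens(shared_context, task_tokens):
    """Hypothetical model: one session loads the shared context once."""
    return shared_context + sum(task_tokens)


def parallel_tokens(shared_context, task_tokens):
    """Hypothetical model: every worker loads its own copy of the shared context."""
    return sum(shared_context + tokens for tokens in task_tokens)


# Illustrative numbers only: 20k of shared context and three 10k tasks.
tasks = [10_000, 10_000, 10_000]
print(single_session_tokens(20_000, tasks))  # 50000
print(parallel_tokens(20_000, tasks))        # 90000
```

Under this model, the extra cost grows with both the number of workers and the amount of context each one has to load.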

## Choose an approach

The right approach depends on who coordinates the work, whether the workers need to communicate, and whether they edit the same files:

* **Who coordinates the work?**
  * Claude delegates and collects results inside one conversation: [subagents](/docs/en/sub-agents)
  * You hand off independent tasks and check back later: [agent view](/docs/en/agent-view)
  * Claude plans, assigns, and supervises a group of workers: [agent teams](/docs/en/agent-teams), experimental and disabled by default
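  * A script holds the plan instead of Claude's turn-by-turn judgment: [dynamic workflows](/docs/en/workflows). See [how workflows compare to subagents and skills](/docs/en/workflows#when-to-use-a-workflow)
  * You describe long-running work once and Claude starts and tracks parallel threads: [projects](/docs/en/claude-projects)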
* **Do the workers need to talk to each other?** Claude can pass findings with [cross-session messaging](/docs/en/cross-session-messaging) between sessions you run yourself, including the sessions you dispatch from agent view. Subagents report results back to the conversation that spawned them, and agent view sessions report results only to you. Teammates in an agent team message each other directly and, when they [have the Task tools](/docs/en/tools-reference#task-tool-availability), share a task list.
* **Do the tasks touch the same files?** If so, isolate the work with [worktrees](/docs/en/worktrees). Subagents and sessions you run yourself can each use a separate worktree. Agent teams don't isolate teammates in worktrees, so [partition the work](/docs/en/agent-teams#avoid-file-conflicts) and give each teammate a different set of files.
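
The coordination and file-overlap questions can be sketched as a small check you might run against a planned split of work. The function names, coordinator labels, and file plan are hypothetical, and the sketch leaves projects and dynamic workflows out.

```python
from collections import Counter

# Hypothetical labels for who coordinates the work.
APPROACH = {
    "claude_delegates": "subagents",
    "you_dispatch": "agent view",
    "claude_supervises": "agent teams",
}


def overlapping_files(plan):
    """Return the files that more than one worker plans to edit."""
    counts = Counter(path for files in plan.values() for path in set(files))
    return {path for path, owners in counts.items() if owners > 1}


def recommend(coordinator, plan):
    """Hypothetical helper: return (approach, how to handle shared files)."""
    approach = APPROACH[coordinator]
    if not overlapping_files(plan):
        return approach, "no overlap"
    if approach == "agent teams":
        # Teammates aren't isolated in worktrees, so ownership must be split.
        return approach, "repartition files"
    # Subagents and agent view sessions can each use a worktree.
    return approach, "use worktrees"


# Made-up plan in which both workers edit models.py.
plan = {"api": {"api.py", "models.py"}, "db": {"db.py", "models.py"}}
print(recommend("claude_supervises", plan))  # ('agent teams', 'repartition files')
print(recommend("claude_delegates", plan))   # ('subagents', 'use worktrees')
```

Worktrees keep workers from overwriting each other's edits, but changes to the same file on different branches can still conflict at merge time, so a plan with no overlap is the simplest to integrate.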

## Check on running work

The command for checking on running work depends on which approach you used:

* For background sessions, `claude agents` opens [agent view](/docs/en/agent-view): one screen showing every session, its state, and which ones need your input.
* For a [named](/docs/en/sub-agents#subagent-names) background subagent in the current session, type `@` and the first letter of its name to see its status. To [create and edit custom subagents](/docs/en/sub-agents#configure-subagents), ask Claude or edit the files in `.claude/agents/` or `~/.claude/agents/`.
* For anything running in the background of the current session, `/tasks` lists each item and lets you check on, attach to, or stop it. The list also includes subagents that have finished.
* For dynamic workflows, `/workflows` lists running and completed runs, the phase each is in, and how many agents have finished.
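
If you'd rather create a custom subagent file than ask Claude for one, a minimal sketch might look like the following. It assumes a subagent is a Markdown file with YAML frontmatter (`name`, `description`, `tools`) followed by the system prompt; check the subagents guide for the fields your version supports. The `write_subagent` helper and the `log-scanner` agent are hypothetical.

```python
from pathlib import Path


def write_subagent(root, name, description, tools, prompt):
    """Hypothetical helper: write <root>/.claude/agents/<name>.md and return its path."""
    agents_dir = Path(root) / ".claude" / "agents"
    agents_dir.mkdir(parents=True, exist_ok=True)

    # Assumed format: YAML frontmatter, then the system prompt as the body.
    # Values are written unquoted, so avoid YAML-special text such as ": ".
    lines = [
        "---",
        f"name: {name}",
        f"description: {description}",
        f"tools: {', '.join(tools)}",
        "---",
        "",
        prompt,
        "",
    ]
    path = agents_dir / f"{name}.md"
    path.write_text("\n".join(lines), encoding="utf-8")
    return path
```

For example, `write_subagent(".", "log-scanner", "Summarizes errors in log files", ["Read", "Grep"], "Report only distinct errors.")` would write to `.claude/agents/` in the current project, while passing `Path.home()` as `root` would target `~/.claude/agents/`.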

For a desktop view of all your sessions, see [parallel sessions in the desktop app](/docs/en/desktop#work-in-parallel-with-sessions).

## Learn more

Each guide below covers setup and configuration for one approach or supporting tool:

* [Create custom subagents](/docs/en/sub-agents): define reusable specialists and control which tools they can use.
* [Manage agents with agent view](/docs/en/agent-view): dispatch sessions, watch their state, and attach when one needs you.
* [Orchestrate agent teams](/docs/en/agent-teams): set up a lead and teammates, assign tasks, and review their work.
* [Orchestrate dynamic workflows](/docs/en/workflows): run a bundled workflow or have Claude write one that runs many subagents and verifies their findings against each other.
* [Run parallel sessions with worktrees](/docs/en/worktrees): start Claude in an isolated checkout, control what gets copied in, and clean up afterward.