# Claude Approvals
Source: https://code.claude.com/docs/en/approvals

Use a policy file and a pull request check to set how many people have to approve changes to a path in your GitHub repository, and where Claude may approve

Claude Approvals is a check on GitHub pull requests that reports who still has to approve. It follows a [policy](/docs/en/approvals-policy), a file in your repository that can set how many people have to approve a change to a path and where Claude may approve.

> [!TIP]
>
> To turn on Claude Approvals in a repository, follow [Set up Claude Approvals](/docs/en/approvals-setup).

To evaluate a pull request, Approvals reads the policy, finds the rules that apply, and counts approvals:

![Diagram of how Claude Approvals evaluates a pull request. Approvals reads the policy on the default branch, finds the rules that apply and takes the strictest, and counts approvals. A check and a comment appear on the pull request. If the policy allows, an approving review appears too.](https://mintcdn.com/claude-code/gL7ZNMqlDOLl_1GR/images/approvals-flow.svg?fit=max\&auto=format\&n=gL7ZNMqlDOLl_1GR\&q=85\&s=9055354de5c1cb55a80d9b17dd717d8c)

Use Approvals to set how many people have to approve a change, with more on risky changes and fewer on routine ones. For example, you can require two people for billing code, and one person for test fixtures once [Code Review](/docs/en/code-review) passes.
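
A minimal sketch of that split, assuming the hypothetical directories `billing/` and `tests/fixtures/`. It uses only keys shown on this page, so it leaves out the condition that Code Review passes:

```yaml
# .claude/approvals.yml (sketch; both paths are hypothetical)
version: 1
mode: observe
rules:
  # Risky code: ask for two people.
  - purpose: "Billing changes take two people."
    paths: ["billing/**"]
    verdict: { claude: comments, seats: 2 }
  # Routine files: ask for one person. The Code Review condition is omitted.
  - purpose: "Test fixture changes take one person."
    paths: ["tests/fixtures/**"]
    verdict: { claude: comments, seats: 1 }
```

Because Approvals takes the strictest rule that applies, a pull request that touches both directories should need two people.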

> [!NOTE]
>
> For permission prompts in a Claude Code session, see [Configure permissions](/docs/en/permissions).

## Find Claude Approvals on a pull request

Approvals adds a check named **Claude Approvals** to the pull requests that it evaluates. The check's title says what's still needed, such as **Waiting on human review from any person (1/2)**. A title that starts with **(observe mode)** means that the policy wasn't enforced when the check ran. In [observe mode](#set-up-claude-approvals), the check shows what your policy would decide.

Claude also posts a comment that gives the reasons for the check's result.

Your policy can let Claude post an approving review too:

* **In github.com repositories where the Claude GitHub App reports the check**: that review comes from `claude[bot]`
* **On a pull request that `claude[bot]` opened**: that review comes from `claude-approvals[bot]`, once you add the [Claude Approvals GitHub App](/docs/en/approvals-pull-requests#pull-requests-that-claude-opens)

For the common titles and what to do about each, see [Find your approval status and what to do next](/docs/en/approvals-pull-requests#find-your-approval-status-and-what-to-do-next). If a pull request has no check, see [No Claude Approvals check appeared](/docs/en/approvals-troubleshooting#no-claude-approvals-check-appeared).

## Example policy

You write a policy as a list of rules in `.claude/approvals.yml`.

This policy has one rule, which asks for two people on every change:

```yaml
# .claude/approvals.yml
version: 1
mode: observe
rules:
  - purpose: "A change takes two people, and Claude doesn't approve."
    paths: ["**"]
    verdict: { claude: comments, seats: 2 }
    advisory: [claude/code_review]
```

Each part of the policy sets one thing:

* **`mode: observe`**: starts the policy in [observe mode](#set-up-claude-approvals)
* **`purpose`**: says why the rule exists
* **`paths`**: names the files that the rule matches, which here is every file
* **`seats: 2`**: asks for two people, one of whom [can be the author](/docs/en/approvals-policy#whether-a-pull-request’s-author-counts)
* **`claude: comments`**: means that Claude doesn't approve
* **`advisory`**: [keeps automatic Code Reviews](#keep-automatic-code-reviews)

You can also give a rule a condition, which can read facts about the pull request and classifiers' answers:

* **[Facts](/docs/en/approvals-policy#if) about the pull request**: such as how many lines changed, who opened it, and which branch it targets
* **A [classifier's](/docs/en/approvals-classifiers) answer**: a model's judgment on a question such as how risky the change is

A condition can't read CI results, so keep CI as its own required check in GitHub.
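
One way to keep CI separate, assuming you use GitHub Actions, is a workflow that runs on pull requests. In this sketch, the file name, the `test` job, and the `make test` command are hypothetical:

```yaml
# .github/workflows/ci.yml (hypothetical file name)
name: CI
on:
  pull_request:
jobs:
  # Hypothetical job; GitHub reports it as a check named "test".
  test:
    runs-on: ubuntu-latest
    steps:
      - uses: actions/checkout@v4
      # Hypothetical command; replace it with your own test command.
      - run: make test
```

The workflow only reports the check. To make it block a merge, mark it as required in your GitHub branch rules.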

## Before you turn on Approvals

Before you add a policy file to a repository, check whether your organization qualifies and who can turn Approvals on or off. Then review what Approvals changes for merges, Code Review, and billing.

### Availability

Approvals is in public beta for Claude organizations on [Team and Enterprise](/docs/en/feature-availability#features-that-require-a-claude-subscription) plans, as part of [Claude Ship](/docs/en/claude-ship). It works on github.com, including GitHub Enterprise Cloud. Compliance settings limit who can use it:

* **Not available**: with [Zero Data Retention](/docs/en/zero-data-retention) enabled, the [HIPAA configuration](/docs/en/hipaa-setup) applied, or customer-managed encryption keys (CMEK)
* **Can't start Approvals**: with FERPA or Access Transparency settings

### Who can turn Approvals on or off

Once the [prerequisites](/docs/en/approvals-setup#prerequisites) are met, anyone who can merge a policy file into the default branch can turn Approvals on. An Owner or [Claude Ship admin](/docs/en/claude-ship#delegate-claude-ship-administration) of the Claude organization can [turn Approvals off](/docs/en/approvals-setup#turn-off-approvals) for the whole organization. Approvals then stays off even when someone merges a policy file.

### Merges without human review

A pull request can merge without human review when your policy or your GitHub rules allow it, for example:

* **You leave the check optional**: an optional check doesn't block a merge. For the **Claude Approvals** check to block a merge, make it a required check in GitHub and enforce the policy
* **You set the [`seats`](/docs/en/approvals-policy#verdict) field to `1` or `0`**: with `seats: 1`, the author can meet the requirement alone. With `seats: 0`, a pull request can merge without any human review, whether a person or a bot wrote it. To require approval from a person other than the authors, [add a policy rule that excludes authors](/docs/en/approvals-github-rules#ask-for-a-person-who-isn’t-an-author)
* **GitHub counts Claude's approval**: if you require one approval in a GitHub branch rule, Claude's approving review can be that approval. To stop Approvals from posting that review, add an unconditional `claude: comments` rule to an enforced [root policy file](/docs/en/approvals-policy#where-to-put-a-policy-file). Write it for every path and set `nested: inherit` on it, as in [the rule that excludes authors](/docs/en/approvals-github-rules#ask-for-a-person-who-isn’t-an-author). A parent policy file can bypass that rule with [`nested: bypass`](/docs/en/approvals-policy#rule-keys)
* **You set `claude: approves` on a rule**: Claude can approve an unreviewed change. To get a review first, [let Claude approve only when Code Review passes](/docs/en/approvals-setup#let-claude-approve-when-code-review-passes)
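
To show what to watch for, this sketch combines two of the cases above, `seats: 0` and `claude: approves`, in one rule. The `docs/` directory is hypothetical:

```yaml
# Fragment of .claude/approvals.yml (sketch; the path is hypothetical)
rules:
  - purpose: "Docs changes don't need a person."
    paths: ["docs/**"]
    # No people are required, and Claude can approve an unreviewed change.
    verdict: { claude: approves, seats: 0 }
```

If no stricter rule applies and your GitHub rules allow it, a pull request that changes only files under `docs/` could merge without any human review.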

For other ways that a pull request can merge without human review, see [Merges without human review](/docs/en/approvals-github-rules#merges-without-human-review).
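
The unconditional root rule that stops Claude's approving review might look like the following sketch. It assumes that `nested` sits at the same level as `paths`, and it borrows `seats: 2` from the [example policy](#example-policy):

```yaml
# Fragment of the root .claude/approvals.yml (sketch)
rules:
  - purpose: "Claude doesn't approve anywhere in this repository."
    paths: ["**"]     # every path, with no condition
    nested: inherit   # placement assumed; check the rule keys reference
    # seats: 2 is borrowed from the example policy; choose your own count.
    verdict: { claude: comments, seats: 2 }
```

The fragment leaves out `version` and `mode`. The rule has to be in an enforced policy file to have this effect.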

### Keep automatic Code Reviews

[Code Review](/docs/en/code-review), another Claude Ship agent, can review each pull request automatically. Automatic reviews normally stop on a pull request when every changed file is under a directory with a policy file, unless a rule for those files names the `claude/code_review` classifier. They stop whether the policy is enforced or in [observe mode](#set-up-claude-approvals).

To keep automatic reviews, [list `claude/code_review` in a rule](/docs/en/approvals-policy#advisory), as the [example policy](#example-policy) does under `advisory`.
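
A minimal sketch of the difference, assuming a root policy file and the hypothetical directories `src/` and `docs/`:

```yaml
# .claude/approvals.yml (sketch; both paths are hypothetical)
version: 1
mode: observe
rules:
  # Names the classifier, so automatic reviews should continue for these files.
  - purpose: "Source changes take two people."
    paths: ["src/**"]
    verdict: { claude: comments, seats: 2 }
    advisory: [claude/code_review]
  # Doesn't name the classifier.
  - purpose: "Docs changes take one person."
    paths: ["docs/**"]
    verdict: { claude: comments, seats: 1 }
```

With this policy, a pull request that changes only files under `docs/` would normally stop getting automatic reviews, because no rule for those files names `claude/code_review`.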

### Billing for Approvals

Approvals bills your organization's [usage credits](https://support.claude.com/en/articles/12429409-extra-usage-for-paid-claude-plans), by tokens, for the Code Reviews and classifier runs that a policy starts. See [what starts a charge](/docs/en/approvals-setup#what-approvals-costs).

## Set up Claude Approvals

Start your policy in observe mode, where the **Claude Approvals** check shows what your policy would decide without enforcing it. Reviews and classifier runs are still billed in observe mode. For starter policies and setup steps, see [Set up Claude Approvals](/docs/en/approvals-setup).

## Related resources

* [Work with Claude Approvals on a pull request](/docs/en/approvals-pull-requests): check titles and comment commands
* [Approvals and your GitHub rules](/docs/en/approvals-github-rules): required reviews, CODEOWNERS, and merge queues
* [Policy file reference](/docs/en/approvals-policy): keys and an example policy
* [Troubleshoot Claude Approvals](/docs/en/approvals-troubleshooting): when no check appears or a policy file is refused
* [Configure permissions](/docs/en/permissions): permission prompts in Claude Code