# Claude Approvals classifiers
Source: https://code.claude.com/docs/en/approvals-classifiers

Let a Claude Approvals rule depend on Code Review's answer or on a question you define. Add a classifier, read its answer, and limit what a run costs.

In [Claude Approvals](/docs/en/approvals), you decide who has to approve a pull request by writing rules in your [policy file](/docs/en/approvals-policy). A classifier answers a question about the change, such as whether Code Review passed or how risky the change is, and you can make a rule depend on its answer. For example, you can require two people, or only one when a classifier rates the change as low risk.

A rule can base its decision on paths, facts, and classifiers:

* **Paths**: which files the pull request changes
* **[Facts](/docs/en/approvals-policy#if)**: details of the pull request itself, such as how many lines changed or who opened it
* **Classifiers**: the answer to a question about the change. Use one for what paths and facts can't express

Claude Approvals is in [public beta](/docs/en/approvals#availability) for organizations on Team and Enterprise plans.

## How a classifier works

A classifier has a name, a question, and the answers that it can give. Its answer reaches a rule in these steps:

1. **Choose or define a classifier**: `claude/code_review` and `claude/diff` [come with Claude Approvals](#classifiers-anthropic-provides). A custom classifier is a folder in your repository, `.claude/classifiers/<name>/`, on the default branch
2. **Name it in a rule**: write the classifier's name in a rule's condition in your policy file, `.claude/approvals.yml`. For a custom classifier in the folder `change_risk`, the name is `repo/change_risk`, as in `"repo/change_risk = low"`
3. **Approvals runs it on a pull request**: for example, when a pull request opens ready for review and changes a file that the rule matches. See [When a classifier runs](#when-a-classifier-runs). Each run that calls a model is [billed](#what-a-classifier-run-costs) to your organization's usage credits
4. **The rule uses the answer**: the answer helps decide who has to approve. It appears under **Classifier results** in Claude's comment on the pull request, unless a [`reuse`](/docs/en/approvals-policy#reuse) condition reads it

## Example classifier definition

You define a custom classifier in a file named `def.yml`. The file holds the question for the model, in `prompt`, and the answers that the model can pick, in `outputs`.

This example defines a classifier named `change_risk`. Its `prompt` asks the model to rate how risky a change is, and its `outputs` lets the model answer `low`, `medium`, or `high`:

```yaml theme={null}
# .claude/classifiers/change_risk/def.yml
version: 1
description: "How risky is this change to ship?"
model: opus
prompt: |
  Rate how risky this change is to ship.
  high: it touches sign-in, billing or a data migration.
  medium: it changes behavior a user can see.
  low: anything else.
  When two ratings fit, pick the higher.
outputs:
  risk: { type: ordinal, values: [low, medium, high] }
```

Each key in the example does one job:

| Key | In this example |
| :- | :- |
| `version` | The format's version, `1` |
| `description` | One line that says what the classifier asks |
| `model` | The Claude model that answers, here an Opus model |
| `prompt` | The question. It says what each rating means, and which one to pick when two fit |
| `outputs` | The answers that the model picks from. This classifier has one output, `risk`, and its `values` run from least to most |

A definition can also set `inputs`, `tools`, and `budget`. See [Classifier definition file keys](#classifier-definition-file-keys).

### Use the example's rating in a rule

A classifier takes its name from its folder. The example is saved at `.claude/classifiers/change_risk/def.yml`, so you write `repo/change_risk` in your policy file's rules.

To use the rating, compare it with a value in a rule's condition. For example, `if: "repo/change_risk = low"` is true when the model answered `low`. To require fewer people under that condition, see [Read a classifier's answer from a rule](#read-a-classifier’s-answer-from-a-rule).

## Classifiers Anthropic provides

Claude Approvals comes with prebuilt classifiers, `claude/code_review` and `claude/diff`. To use one, write its name in a condition in one of your rules.

### `claude/code_review`

`claude/code_review` tells a rule whether [Code Review](/docs/en/code-review) passed. For example, `if: "claude/code_review = pass"` is true while its answer is `pass`.

`claude/code_review` gives one of these answers:

| Answer | When |
| :- | :- |
| `pass` | A review finished with no [Important finding](/docs/en/code-review-pull-requests#severity-levels) open |
| `fail` | A review finished with an Important finding open |

You can read it in any condition, or list it under [`advisory`](/docs/en/approvals-policy#advisory).

You can also work with the review's findings:

* **To read the severity of its open findings**: write `claude/code_review.severity`, which is `none`, `minimal`, or `high`
* **To choose who can turn `fail` into `pass` by closing the Important findings**: name them in your policy's [`findings`](/docs/en/approvals-policy#findings) lists
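
As a minimal sketch, a rule could read the review's answer in an override to require fewer people after a passing review. The `src/**` pattern and the seat counts are hypothetical:

```yaml theme={null}
# .claude/approvals.yml
version: 1
rules:
  - purpose: "Two people. One is enough when Code Review passes."
    paths: ["src/**"]  # hypothetical path pattern
    verdict: { claude: comments, seats: 2 }  # hypothetical seat counts
    override:
      # Applies only while the answer is `pass`
      - { if: "claude/code_review = pass", verdict: { claude: comments, seats: 1 } }
```

On `fail`, the override's condition is false, so the rule's own two-seat verdict stays in place.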

### `claude/diff`

`claude/diff` tells a rule how much a pull request changed since an approval or an earlier answer. It answers `trivial`, `same_intent`, or `different`.

Read it in a condition under [`reuse`](/docs/en/approvals-policy#reuse), which says which approvals and earlier answers still count after a push.

## Add a custom classifier

With a custom classifier, you write a question about a pull request, and a Claude model answers it. To check its answers before you merge it, [test it on past pull requests](/docs/en/eval-builder#test-a-claude-approvals-classifier).

You define the classifier in a file in your repository, then name it in a rule:

1. **Define the classifier**: create a folder under `.claude/classifiers/`, named in lower-case letters, digits, and `_`. In it, save a [`def.yml`](#classifier-definition-file-keys) that holds the question and the answers to pick from. In a rule, you write the folder `change_risk` as `repo/change_risk`.
2. **Name it under `advisory`**: in the root `.claude/approvals.yml`, pick a rule that has a `verdict` and whose `paths` match the files that you want judged, and list the classifier under that rule's [`advisory`](/docs/en/approvals-policy#advisory). Under `advisory`, the classifier runs and [is billed](#what-a-classifier-run-costs), and decides nothing.
3. **Merge both files**: open one pull request with both files, and wait for Claude's comment on it. If the rule that you edited is enforced, expect a warning that says "rules still hold on these files", which doesn't block the merge. Merge the pull request once the **Policy files in this change** section of that comment reports no refusal.
4. **Read its answers**: open a pull request that changes a file matching the rule's `paths`, and [look for the answer](#when-a-classifier’s-answer-appears) in Claude's comment.
5. **Let a rule depend on it**: once you trust the answers, [read them from a rule](#read-a-classifier’s-answer-from-a-rule).
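
Step 2 could look like this sketch. It assumes that `advisory` takes a YAML list of classifier names, so check the exact form in the [policy file reference](/docs/en/approvals-policy#advisory). The `src/**` pattern is hypothetical:

```yaml theme={null}
# .claude/approvals.yml
version: 1
rules:
  - purpose: "Two people. The risk rating is reported and decides nothing."
    paths: ["src/**"]  # hypothetical path pattern
    verdict: { claude: comments, seats: 2 }  # the rule needs a verdict
    advisory: ["repo/change_risk"]  # assumed list form; runs are billed
```

Whatever `repo/change_risk` answers here, the rule still asks for two people.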

### When a classifier's answer appears

After you merge a classifier's definition and the rule that names it, wait five minutes. Then open a non-draft pull request that changes a file matching the rule's `paths` patterns. Look for the classifier's line in one of these places:

* **Claude's comment**: under **Classifier results**
* **The Claude Approvals check's summary**: under **Advisory classifiers (not counted toward this verdict)**

At first, the line reads "no result recorded yet". A run can take up to 10 minutes, or longer if the classifier's `def.yml` sets a longer [time limit](#budget). Under an enforced rule, the line doesn't update when the run ends.

The answer appears the next time Approvals evaluates the pull request, such as when someone approves it or requests changes. The line then reads, for example, "`repo/change_risk`: reported `low` (advisory)".

If the answer doesn't appear, check which case applies:

* **The line still shows no result**: wait until the run's time limit is up, then have someone approve the pull request or request changes
* **Your classifier has no line**: check that the rule that names the classifier has a `verdict`, and that its `paths` match the file you changed

## Read a classifier's answer from a rule

To make a rule depend on a classifier's answer, write the classifier's name in a condition: the rule's own `if`, or the `if` of an [`override`](/docs/en/approvals-policy#override). Once you trust the answers that `repo/change_risk` gives under `advisory`, move its name into an override's `if`.

Keep the strict verdict on the rule itself, because the rule's verdict applies [when a run gives no answer](#what-a-rule-sees-when-a-classifier-run-gives-no-answer).

To require two people, or one when the `repo/change_risk` classifier answers `low`, write a rule like this one:

```yaml theme={null}
# .claude/approvals.yml
version: 1
rules:
  - purpose: "Two people. One is enough when the risk is low."
    paths: ["**"]
    verdict: { claude: comments, seats: 2 }
    override:
      - { if: "repo/change_risk = low", verdict: { claude: comments, seats: 1 } }
```

### Ways to read a classifier in a condition

A condition can read a classifier in these forms:

| Form | Example | Reads |
| :- | :- | :- |
| Name alone | `"repo/change_risk <= medium"` | The only output |
| `.output` | `"repo/api_review.breaking = yes"` | One output by name. Required when the classifier's definition has several |
| `.severity` | `"repo/api_review.severity >= high"` | The worst open finding, from `none`, `minimal`, `low`, `medium`, `high`, or `critical`. Needs `findings` in `tools` |
| `(input=value)` | `"claude/code_review(level=deep) = pass"` | A run with that input. Code Review's `level` is `quick`, `standard`, or `deep` |
| `= error`, `= incomplete` | `"repo/change_risk = error"` | How a run ended with no answer |
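
This sketch uses two of these forms, `.output` and `(input=value)`, in separate rules. It assumes a `repo/api_review` classifier whose `breaking` output has the values `yes` and `no`. The paths and seat counts are hypothetical:

```yaml theme={null}
# .claude/approvals.yml
version: 1
rules:
  - purpose: "Two people on the API. One when nothing breaks."
    paths: ["api/**"]  # hypothetical path pattern
    verdict: { claude: comments, seats: 2 }
    override:
      # Reads one output by name; assumes `breaking` can be `no`
      - { if: "repo/api_review.breaking = no", verdict: { claude: comments, seats: 1 } }
  - purpose: "Two people on billing. One after a deep review passes."
    paths: ["billing/**"]  # hypothetical path pattern
    verdict: { claude: comments, seats: 2 }
    override:
      # Reads a Code Review run with the `level` input set to `deep`
      - { if: "claude/code_review(level=deep) = pass", verdict: { claude: comments, seats: 1 } }
```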

## Classifier definition file keys

Write a classifier's definition in `def.yml`, which can be up to 64 KiB. For a whole file, see [Example classifier definition](#example-classifier-definition).

You can write these keys in `def.yml`:

| Key | Required | Values |
| :- | :- | :- |
| `version` | Yes | `1`, as a bare number |
| `description` | Yes | One line, up to 1,000 characters |
| `model` | Yes | A model family in lower case, such as `opus` or `sonnet`, or the exact Claude API ID of a generally available model from the [models overview](https://platform.claude.com/docs/en/about-claude/models/overview). The model has to [support auto mode](/docs/en/permission-modes#eliminate-prompts-with-auto-mode) |
| `prompt` | This or `prompt.md` | The question. For a long one, save `prompt.md` beside `def.yml`, up to 512 KiB |
| [`outputs`](#outputs) | No | A map of output names to their types and values |
| [`inputs`](#inputs) | No | A map of input names that a rule can set |
| [`tools`](#tools) | No | A list |
| [`budget`](#budget) | No | `{ time, cost }` |

If you name a model family, the classifier's model, cost, and answers can change without any pull request to your repository. If you name an exact ID, the classifier stops loading when that model is retired. Your organization's list of allowed models applies to these runs.
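
As a sketch of the `prompt.md` option, the `change_risk` definition could leave out `prompt`, assuming that the question is saved in `.claude/classifiers/change_risk/prompt.md`:

```yaml theme={null}
# .claude/classifiers/change_risk/def.yml
# No `prompt` key: assumes the question is in prompt.md in this folder
version: 1
description: "How risky is this change to ship?"
model: opus
outputs:
  risk: { type: ordinal, values: [low, medium, high] }
```

Moving the question out keeps `def.yml` under its 64 KiB limit, while `prompt.md` can hold up to 512 KiB.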

### `outputs`

Give each output a `type`, and write names and values in lower-case letters, digits, and `_`. Don't name an output `severity`, and don't use `true`, `false`, `error`, `incomplete`, or `complete` as a value. Put quotes around `"yes"` and `"no"`.

| `type` | Also needs | [Operators](/docs/en/approvals-policy#if) in a condition |
| :- | :- | :- |
| `criteria` | `values`, a list of words | `=`, `!=` |
| `ordinal` | `values`, least first | All six: `=`, `!=`, `<`, `<=`, `>`, `>=` |
| `numeric` | `min` and `max`, whole numbers | All six: `=`, `!=`, `<`, `<=`, `>`, `>=` |
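
This sketch of an `api_review` definition has one output of each type. The prompt, the `reach` and `endpoints` outputs, and all of the values are hypothetical:

```yaml theme={null}
# .claude/classifiers/api_review/def.yml
version: 1
description: "Does this change break the API, and for whom?"
model: opus
prompt: |
  Review how this change affects the API.
  breaking: yes if an existing caller has to change its code, otherwise no.
  reach: the widest audience affected, from internal, partners, or everyone.
  endpoints: how many endpoints change. Answer 20 for 20 or more.
outputs:
  # Quoted so that YAML doesn't read yes and no as booleans
  breaking: { type: criteria, values: ["yes", "no"] }
  # Hypothetical output, listed least first
  reach: { type: ordinal, values: [internal, partners, everyone] }
  # Hypothetical output, bounded by whole numbers
  endpoints: { type: numeric, min: 0, max: 20 }
```

Because this definition has several outputs, a condition has to name one, as in `"repo/api_review.reach >= partners"`.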

### `inputs`

An input is a value that a rule can set for a run. Define each input under `inputs` in `def.yml`, then set it from a rule in parentheses after the classifier's name, as in `repo/change_risk(rigor=thorough)`. Give each input a `default`, and either `values` or `min` and `max`, as in `rigor: { values: [quick, thorough], merge: right, default: quick }`. Say in your prompt what each value changes.

An input's `merge` says what happens when rules ask for different values on one pull request:

| `merge` | What runs |
| :- | :- |
| `left`, `right` | One run, with the requested word that comes earlier (`left`) or later (`right`) in `values` |
| `min`, `max` | One run, with the smaller (`min`) or larger (`max`) number |
| `list` | One run, with every word asked for |
| Omitted | A separate billed run for each value |
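
As a minimal sketch, the `change_risk` definition could take the `rigor` input like this. The prompt's wording for each value is hypothetical:

```yaml theme={null}
# .claude/classifiers/change_risk/def.yml
version: 1
description: "How risky is this change to ship?"
model: opus
# The two `rigor` lines in the prompt are hypothetical wording
prompt: |
  Rate how risky this change is to ship as low, medium or high.
  When rigor is quick, judge from the title and the list of changed files.
  When rigor is thorough, read the whole diff before you answer.
inputs:
  # `right` keeps the requested word that comes later in `values`
  rigor: { values: [quick, thorough], merge: right, default: quick }
outputs:
  risk: { type: ordinal, values: [low, medium, high] }
```

If one rule asks for `rigor=quick` and another asks for `rigor=thorough` on the same pull request, `merge: right` gives one run with `thorough`. Without `merge`, you'd be billed for two runs.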

### `tools`

List an entry under `tools` to let a run do more:

| Entry | Lets a run | Limit |
| :- | :- | :- |
| `findings` | Read parts of the pull request's review threads, report findings as new threads, and resolve or reopen its own threads | 16 open threads |
| `comment` | Post one comment | 5,000 characters |
| `code` | Read files beyond the diff | Read-only |
| `labels` | Add labels that the repository already has, and remove the ones it added | 8 labels. None whose name starts with `approvals:` or `claude-` |
| `reviewers` | Add reviewers, and remove the ones it added | 8 reviewers |

The tools that you list also work on [pull requests from forks and outside contributors](/docs/en/approvals-pull-requests#pull-requests-from-forks-and-outside-contributors). A pull request's author can write text that steers how a run uses those tools.

A run is in observe mode while your policy file, or every rule that names the classifier and matches a changed file, says [`mode: observe`](/docs/en/approvals-policy#rule-keys). In observe mode, a run keeps only `findings` and `code` from its `tools`, and Approvals can list new findings in the comment that explains its verdict instead of opening new review threads.
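
This sketch shows a definition that lists three tools. The `migration_check` classifier, its prompt, and its output are hypothetical:

```yaml theme={null}
# .claude/classifiers/migration_check/def.yml (hypothetical classifier)
version: 1
description: "Is this data migration safe to run?"
model: opus
prompt: |
  Read the migration and the code that uses the changed tables.
  Report each unsafe step as a finding, and summarize them in one comment.
  Answer unsafe if any step can lose data, otherwise safe.
outputs:
  migration: { type: criteria, values: [safe, unsafe] }
# `code` reads beyond the diff, `findings` enables `.severity` in conditions,
# and `comment` is dropped in observe mode
tools: [code, findings, comment]
```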

#### `labels`

Don't grant `labels` where a label gates a merge, a deploy, or a workflow. A label that a run adds is a real label on the pull request, and anything that reads labels can act on it.

For example, once a maintainer [vouches for a fork's commit](/docs/en/approvals-pull-requests#pull-requests-from-forks-and-outside-contributors), the pull request's text could steer a run into adding a `safe-to-test` label that starts a workflow with your secrets.

#### `reviewers`

Say in your prompt whom to add, by login, and name people who have write access. Where a rule that [applies](/docs/en/approvals-policy#how-rules-combine-into-one-verdict) [reads the classifier's answer](#read-a-classifier’s-answer-from-a-rule), the **Claude Approvals** check can wait for the added reviewers' approval, on top of [`seats`](/docs/en/approvals-policy#verdict). With a policy file in a subdirectory, [list the classifier only under `advisory`](/docs/en/approvals-policy#policy-files-in-subdirectories).

To remove a reviewer who can't approve, first merge a change to the classifier's prompt so that it stops adding that person, and allow five minutes. Then comment [`@claude approvals rerun`](/docs/en/approvals-pull-requests#comment-commands-for-approvals) on the pull request.
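
A definition that adds a reviewer might look like this sketch. The `schema_owner` classifier and the `example-dba` login are hypothetical, and the login is assumed to have write access:

```yaml theme={null}
# .claude/classifiers/schema_owner/def.yml (hypothetical classifier)
version: 1
description: "Does this change alter the database schema?"
model: sonnet
# `example-dba` is a placeholder login; name someone with write access
prompt: |
  Answer yes if this change alters the database schema, otherwise no.
  When the answer is yes, add example-dba as a reviewer. Add no one else.
outputs:
  schema_change: { type: criteria, values: ["yes", "no"] }
tools: [reviewers]
```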

### `budget`

Set `time`, `cost`, or both under `budget`, as in `budget: { time: 300, cost: 5 }`. A run that reaches either limit stops, and a condition then reads `incomplete`. If you ask for more than the maximum, the run gets the maximum and Approvals warns you.

| Key | Unit | Default | Maximum |
| :- | :- | :- | :- |
| `time` | Whole seconds | `600` | `3600` |
| `cost` | Whole US dollars | `10` | `10` |

Approvals stops a run when its estimated spend reaches `cost`, so the final bill can be higher than `cost`. With `cost` under \$5, a run on a large pull request can stop before it answers.

## How a classifier run behaves

Your rule's result can depend on when its classifier runs, what the run can read, and whether it answers.

### When a classifier runs

A `repo/` classifier runs on a pull request only if you name it in a matching rule: in an `if`, an override's `if`, a `reuse` condition, or `advisory`. On a [pull request from a fork](/docs/en/approvals-pull-requests#pull-requests-from-forks-and-outside-contributors), `repo/` classifiers don't start before a maintainer vouches for the commit. For `claude/code_review`, see [when Approvals starts a review](/docs/en/approvals-setup#what-approvals-costs).

* **What can start a run**: a pull request opens ready for review, is marked ready, or is reopened. A run can also start when a push changes the diff, the pull request is retargeted, or someone [reruns the Claude Approvals check](/docs/en/approvals-pull-requests#comment-commands-for-approvals). After you merge a policy file change, such as one that [ends observe mode](/docs/en/approvals-setup#enforce-your-policy-and-require-claude-approvals), Approvals automatically evaluates some open pull requests, which can start a run on each.
* **Which definition runs**: the default branch's copy of the definition and prompt. A pull request's own copy doesn't run. The files in the classifier's folder are [protected files](/docs/en/approvals-policy#protected-files).
* **A changed definition ends earlier answers**: an edit to `def.yml` or `prompt.md` counts once it's on the default branch. An open pull request keeps its check until its next evaluation, such as a push or a rerun. That evaluation drops the earlier answer, and the classifier can run again.
* **After a push that changes the diff**: an earlier answer can count in the cases listed under the [`reuse` key](/docs/en/approvals-policy#reuse), or where the push changes only [covered](/docs/en/approvals-policy#how-rules-combine-into-one-verdict) files whose rules don't name the classifier.
* **After a run that read the commit messages**: any push can start another run.
* **After three answers on the same diff**: a `repo/` classifier normally repeats its last answer. To let the classifier run again, push a commit that changes the diff, or merge a change to its definition or prompt.
* **Order**: with `run: sequential`, the default, an override's classifiers normally wait for the overrides above it. With `run: parallel`, they can all start at once, which can bill runs that no verdict needed.

### What a classifier run can read and change

A `repo/` classifier's run is a Claude Code cloud session on Anthropic's infrastructure. If your organization requires self-hosted compute, a condition reads `error` in place of that run's answer.

Check what the session can read and what it can change:

* **What it can read**: the pull request's title, description, labels, author, commit messages, changed files, diff, approvals, and required reviewers, the classifier's earlier runs, your policy files, and the files under `.claude/classifiers/`. With `findings` in `tools`, it reads parts of the review threads
* **What `code` adds**: read-only copies of files at the pull request's head and on the default branch. Some files are left out, such as `CLAUDE.md`, `AGENTS.md`, `.claude/`, `.mcp.json`, and files whose names end in `.pdf`
* **What it can change**: the session's GitHub access is read-only. Where [`tools`](#tools) lists an entry that writes, the run records what it asks for, and Approvals can carry it out after the run

A run reads text that the pull request's author wrote, and that text can try to steer the classifier's answer. On paths that matter, [ask for a person](/docs/en/approvals-github-rules#ask-for-a-person-who-isn’t-an-author) in a rule that reads no classifier.

### What a rule sees when a classifier run gives no answer

When a run ends with no answer, a condition normally reads one of these values:

| A condition reads | When |
| :- | :- |
| `incomplete` | The run ended by itself without a usable answer, such as at its [time or cost limit](#budget) |
| `error` | The run failed to start, was interrupted, or ran longer than the check waits |

In both cases, an override that needs the answer leaves the rule's own `verdict` in place. A rule's own `if` that needs the answer fails the **Claude Approvals** check, with the title **A classifier had no result**.

To choose another verdict, put [an override](/docs/en/approvals-policy#override) on `= error` or `= incomplete` above the overrides that read the answer. An override can't choose another verdict for a missing answer in a rule's own `if`. In that case, move the comparison that reads the classifier from the rule's `if` into an override.
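
As a minimal sketch, this rule picks its own verdict for an `incomplete` run and keeps the rule's verdict for an `error`. The seat counts are hypothetical:

```yaml theme={null}
# .claude/approvals.yml
version: 1
rules:
  - purpose: "Two people. Three when the run is incomplete, one when the risk is low."
    paths: ["**"]
    # No override handles `error`, so this verdict applies to it
    verdict: { claude: comments, seats: 2 }
    override:
      # Placed above the override that reads the answer; hypothetical seat count
      - { if: "repo/change_risk = incomplete", verdict: { claude: comments, seats: 3 } }
      - { if: "repo/change_risk = low", verdict: { claude: comments, seats: 1 } }
```

The rule has no `if` of its own that reads the classifier, so a missing answer changes who has to approve instead of failing the check with **A classifier had no result**.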

## What a classifier run costs

A run that calls a model is billed to your organization's usage credits, by tokens:

| Classifier | What's billed |
| :- | :- |
| A custom classifier, `repo/<name>` | Each run. That includes runs in observe mode, runs under `advisory`, and runs that end with no answer. After an error, Approvals can start the run again by itself, more than once, and each of those runs is billed |
| `claude/diff` | Each answer that calls a model |
| `claude/code_review` | Billed as [Code Review](/docs/en/code-review-costs) |

### Limit what a custom classifier costs

You can cap one run, cap the month, pick a lower-cost model, or start fewer runs:

* **Cap one run**: in the classifier's `def.yml`, add `budget: { cost: 5 }`. Approvals stops a run when its estimated spend reaches that many US dollars, and the bill can be higher. With no [`budget`](#budget), the cap is \$10
* **Cap the month**: set a [spend limit for classifier runs](/docs/en/approvals-setup#limit-what-a-policy-costs) at [**Organization settings > Usage**](https://claude.ai/admin-settings/usage), which takes an Owner role
* **Pick a lower-cost model**: in `def.yml`, change `model`, for example from `opus` to `sonnet`
* **Start fewer runs**: make your edits to `def.yml` and `prompt.md` in one pull request. After each merged edit, the classifier runs again at each open pull request's next evaluation
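
The two settings that live in `def.yml` can be combined, as in this sketch of a lower-cost `change_risk`. The shortened prompt and the `time` value are illustrative choices, not recommendations:

```yaml theme={null}
# .claude/classifiers/change_risk/def.yml
version: 1
description: "How risky is this change to ship?"
model: sonnet  # lower-cost model than opus
prompt: |
  Rate how risky this change is to ship as low, medium or high.
  When two ratings fit, pick the higher.
outputs:
  risk: { type: ordinal, values: [low, medium, high] }
# Stops at 300 seconds (illustrative) or an estimated 5 US dollars
budget: { time: 300, cost: 5 }
```

A tighter budget makes an `incomplete` result more likely, and a run that ends with no answer is still billed.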

## Related resources

* [Claude Approvals policy file reference](/docs/en/approvals-policy): conditions, overrides, `reuse`, and `findings`
* [Set up Claude Approvals](/docs/en/approvals-setup): observe mode, enforcement, and spend limits
* [Troubleshoot Claude Approvals](/docs/en/approvals-troubleshooting): when a classifier gives no answer
* [Data usage](/docs/en/data-usage): how Anthropic handles data from Claude Code