# Claude Approvals and your GitHub rules
Source: https://code.claude.com/docs/en/approvals-github-rules

See how the Claude Approvals check works with required reviews, CODEOWNERS, and merge queues; what can merge without human review; and who can change a policy.

[Claude Approvals](/docs/en/approvals) adds a check to the GitHub pull requests that it evaluates. The check reports who has to approve a pull request, based on a [policy](/docs/en/approvals-policy) file in your repository. The check blocks a merge only where you make it a required check in GitHub, and your branch rules decide what merges.

If you administer a repository or review its security, check how your policy and your GitHub settings work together before you [enforce the policy](/docs/en/approvals-setup#enforce-your-policy-and-require-claude-approvals):

* **[Merges without human review](#merges-without-human-review)**: the settings that allow them, and how to require approval from a person other than the authors
* **[Required reviews and CODEOWNERS](#required-reviews-and-codeowners)**: how GitHub's own review rules count Claude's approving review, and what to set
* **[Auto-merge and merge queues](#auto-merge-and-merge-queues)**: what can merge without anyone acting
* **[Who can change or loosen a policy](#who-can-change-or-loosen-a-policy)**: who can edit the policy file, stop requiring the check, or steer a classifier's answer

## Merges without human review

A pull request can merge without human review if the **Claude Approvals** check is optional in GitHub or the policy is in [observe mode](/docs/en/approvals-pull-requests#approvals-in-observe-mode). After you require the check and enforce the policy, a pull request can still merge without human review. Causes include the following:

* `seats: 0`, which leaves no seat for a person to fill
* `seats: 1`, which the author can fill
* A [`from` list](/docs/en/approvals-policy#people-lists) that admits bots
* A machine user, a user account that a script or an agent drives, which [can count as a person](/docs/en/approvals-policy#whether-a-pull-request’s-author-counts)
* A [`reuse`](/docs/en/approvals-policy#reuse) that keeps seats after a push
* Files that no rule covers, because the result is neutral and GitHub counts a neutral result as passing
* An open pull request that still has its neutral check from observe mode, which GitHub counts as passing. [Rerun the check](/docs/en/approvals-setup#switch-from-observe-mode-to-enforcement) on it before it merges or [enters a merge queue](#auto-merge-and-merge-queues)
* A [classifier's](/docs/en/approvals-classifiers) answer that you use in the `if` condition of a rule or an override, or in a `reuse` condition, because [a pull request's text can steer](#classifier-answers-that-a-pull-request-can-steer) it. To limit what a steered answer can change, [add a rule that excludes authors](#ask-for-a-person-who-isn’t-an-author)
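
As an illustration, the following sketch combines two of these causes in one policy. The `src/**` path is hypothetical:

```yaml theme={null}
# .claude/approvals.yml
# A loose policy, shown as an example of what to avoid.
version: 1
rules:
  - purpose: "A source change takes one approval."
    # Hypothetical path. No rule covers files outside src/.
    paths: ["src/**"]
    verdict:
      claude: comments
      # The pull request's author can fill this one seat.
      seats: 1
```

With a policy like this, an author can fill the seat on their own change under `src/`, and a change that touches only files that no rule covers gets a neutral result.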

A push directly to the default branch gets no check. In GitHub, require pull requests for changes to that branch.

Claude's [approving review](/docs/en/approvals#find-claude-approvals-on-a-pull-request) can satisfy a GitHub branch rule that requires one approval, so that rule alone doesn't guarantee a human review.

### Ask for a person who isn't an author

To make the **Claude Approvals** check require approval from one person other than the authors on every path, add the rule in the following file to a root [policy file](/docs/en/approvals-policy) that you [enforce](/docs/en/approvals-setup#enforce-your-policy-and-require-claude-approvals):

```yaml theme={null}
# .claude/approvals.yml
version: 1
rules:
  - purpose: "A change takes one person who isn't an author."
    paths: ["**"]
    nested: inherit
    verdict:
      claude: comments
      seats: [{ count: 1, from: [humans, "!pr/authors"] }]
    advisory: [claude/code_review]
```

> [!WARNING]
>
> If you have an [organization policy](/docs/en/approvals-policy#organization-policy), a rule that you add to your repository can replace the organization's rules, even stricter ones. To keep an organization rule in force, [set `nested: inherit` on it](/docs/en/approvals-policy#organization-rules-and-repository-rules) in the organization policy before you add your rule. Setting `inherit` affects every repository that the organization rule matches.
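
For example, an organization rule that stays in force might look like this sketch. The `infra` folder and the count are hypothetical:

```yaml theme={null}
# .claude/approvals.yml, in your config repository
version: 1
rules:
  - purpose: "An infrastructure change takes two people who aren't authors."
    paths: ["org:*/infra/**"] # hypothetical folder
    # Keeps this rule in force when a repository adds its own rule.
    nested: inherit
    verdict:
      claude: comments
      seats: [{ count: 2, from: [humans, "!pr/authors"] }] # hypothetical count
    advisory: [claude/code_review]
```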

The following table explains each part of the example rule in `.claude/approvals.yml`:

| Part of the rule | What it does |
| :- | :- |
| No `if` or `override` | No classifier's answer changes the rule |
| `claude: comments` | Approvals doesn't post Claude's approval |
| `nested: inherit` | The rule also applies under [policy files in subdirectories](/docs/en/approvals-policy#policy-files-in-subdirectories). A parent policy file can bypass it with [`nested: bypass`](/docs/en/approvals-policy#rule-keys) |
| `humans` | A [machine user](/docs/en/approvals-policy#whether-a-pull-request’s-author-counts), a user account that a script or an agent drives, can fill this seat. To keep one out, add its login, as in `[humans, "!pr/authors", "!acme-ci"]` |
| `"!pr/authors"` | Excludes the pull request's [known authors](/docs/en/approvals-policy#whether-a-pull-request’s-author-counts). On a fork's pull request, Approvals can miss who pushed |
| `advisory` | [Keeps automatic Code Reviews](/docs/en/approvals#keep-automatic-code-reviews) |
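
If machine users work in your repository, a version of the rule that keeps them out of the seat could look like this sketch. `acme-ci` comes from the table, and `acme-deploy` is a hypothetical second login:

```yaml theme={null}
# .claude/approvals.yml
version: 1
rules:
  - purpose: "A change takes one person who isn't an author or a machine user."
    paths: ["**"]
    nested: inherit
    verdict:
      claude: comments
      seats:
        - count: 1
          from:
            - humans
            - "!pr/authors"
            # Quote each exclusion: an unquoted ! starts a YAML tag.
            - "!acme-ci"
            - "!acme-deploy" # hypothetical machine user
    advisory: [claude/code_review]
```

Each machine user needs its own entry, so update the list when you create a new one.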

For paths that need more people, copy the rule, narrow `paths`, and raise `count`.
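
A minimal sketch of that change follows. The `payments/**` path and the count of two are hypothetical, so check the [policy file reference](/docs/en/approvals-policy) for how overlapping rules combine:

```yaml theme={null}
# .claude/approvals.yml
version: 1
rules:
  - purpose: "A change takes one person who isn't an author."
    paths: ["**"]
    nested: inherit
    verdict:
      claude: comments
      seats: [{ count: 1, from: [humans, "!pr/authors"] }]
    advisory: [claude/code_review]
  # A copy of the first rule, with narrower paths and a higher count.
  - purpose: "A payments change takes two people who aren't authors."
    paths: ["payments/**"] # hypothetical path
    nested: inherit
    verdict:
      claude: comments
      seats: [{ count: 2, from: [humans, "!pr/authors"] }] # hypothetical count
    advisory: [claude/code_review]
```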

## Required reviews and CODEOWNERS

The following table shows how GitHub's review settings work with your Approvals policy, and what to set:

| GitHub setting | How it works with Approvals | What to do |
| :- | :- | :- |
| Required approvals | GitHub can count Claude's approving review as one approval. GitHub doesn't count an author who fills a seat, or an [`@claude approve`](/docs/en/approvals-pull-requests#comment-commands-for-approvals) comment | Where you require the **Claude Approvals** check, require no more than one approval in GitHub, and ask for more people in `seats`. Otherwise a pull request can stay blocked after the **Claude Approvals** check passes |
| CODEOWNERS | A branch rule can require a Code Owner's review | To name owners in your policy, use a [people list](/docs/en/approvals-policy#people-lists) in `seats` on their paths |
| Stale approvals | Claude posts its approving review on one commit, and GitHub can continue to count that review until it's dismissed. Approvals normally asks GitHub to dismiss the review when Approvals evaluates the next push, and GitHub can [refuse](/docs/en/approvals-pull-requests#approvals-waits-for-people) | On branches that require approvals, turn on **Dismiss stale pull request approvals when new commits are pushed** or **Require approval of the most recent reviewable push** |
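
The first two rows can be sketched as one rule that names owners for a path and asks for two of them in `seats`, while GitHub requires no more than one approval. The path and the `acme/billing` owners in the [people list](/docs/en/approvals-policy#people-lists) are hypothetical:

```yaml theme={null}
# .claude/approvals.yml
version: 1
rules:
  - purpose: "A billing change takes two owners who aren't authors."
    paths: ["billing/**"] # hypothetical path
    nested: inherit
    verdict:
      claude: comments
      seats:
        - count: 2
          # Hypothetical owners.
          from: [acme/billing, "!pr/authors"]
    advisory: [claude/code_review]
```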

## Auto-merge and merge queues

If you use GitHub auto-merge or a merge queue with a policy that doesn't require a person's approval, a change can merge without anyone acting. To have the check ask for a person who isn't an author on every path, [add this rule](#ask-for-a-person-who-isn’t-an-author), and require the **Claude Approvals** check.

Approvals doesn't evaluate the commits that a merge queue creates:

* **The queue's commits**: Approvals normally marks them as passed, with the title **Stamped for merge queue**. If the pull request was last evaluated in [observe mode](/docs/en/approvals-pull-requests#approvals-in-observe-mode), the commit's check normally ends neutral, which GitHub counts as passing, and the title starts with **(observe mode)**
* **Entry to the queue**: GitHub's own rule decides it, normally after the pull request's required checks pass. A pull request can also enter while the check is still running. If the check doesn't pass after that, remove the pull request from the queue
* **Pull requests that were only observed**: after you start enforcing the policy, [rerun the check](/docs/en/approvals-setup#enforce-your-policy-and-require-claude-approvals) on each open pull request before you queue it. If you queue a pull request before you rerun the check, it can merge without meeting the policy
* **The app's permission**: ask an owner of your GitHub organization to accept the Claude GitHub App's [**Merge queues** permission](/docs/en/github-actions#github-app-permissions). Without it, the queue's commits get no check, so queue entries wait wherever GitHub requires the check

## Who can change or loosen a policy

A policy is a file in your repository, so your GitHub permissions decide who can change it.

| Who | What they can do |
| :- | :- |
| Anyone who can merge into the default branch | Change a policy file. A policy file is a [protected file](/docs/en/approvals-policy#protected-files): a pull request that changes it can need approval from a person with write access, and that person can be the pull request's author. A [machine user](/docs/en/approvals-policy#whether-a-pull-request’s-author-counts) counts as a person |
| Anyone who can create a `claude-config` repository in your GitHub organization, or push to the default branch of your [config repository](/docs/en/approvals-policy#organization-policy) | Set the organization's rules, or bypass your repository's rules with `nested: bypass` |
| Anyone with an Owner role in the Claude organization | Pick another config repository, or turn off the organization policy |
| A GitHub repository admin | Stop requiring the **Claude Approvals** check in the repository's own branch rules |
| A [Claude Ship admin](/docs/en/claude-ship#delegate-claude-ship-administration) | Turn off the organization policy, or [turn off Approvals](/docs/en/approvals-setup#turn-off-approvals) |
| Anyone who can bypass every rule that requires the check | Merge past the check |
| Anyone with an [Owner role](/docs/en/server-managed-settings#access-control) in the Claude organization | [Turn off Approvals](/docs/en/approvals-setup#turn-off-approvals) for a GitHub organization, a repository whose **Edit** dialog shows **Claude Approvals**, or the whole Claude organization |
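
Because an author can approve their own change to a policy file, you might add a rule that asks for other people on that file. This sketch assumes that a rule's `paths` can match the policy file and that its seats apply alongside the [protected file](/docs/en/approvals-policy#protected-files) requirement. The count of two is hypothetical:

```yaml theme={null}
# .claude/approvals.yml
version: 1
rules:
  - purpose: "A policy change takes two people who aren't authors."
    # Assumption: a rule can match the policy file itself.
    paths: [".claude/approvals.yml"]
    nested: inherit
    verdict:
      claude: comments
      # Hypothetical count. acme-ci stands in for a machine user to exclude.
      seats: [{ count: 2, from: [humans, "!pr/authors", "!acme-ci"] }]
    advisory: [claude/code_review]
```

Approvals applies policy files from the default branch, so under these assumptions a pull request that removes this rule still has to meet it. The rule doesn't limit the admins, owners, or people with bypass rights in the table.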

### Classifier answers that a pull request can steer

Approvals applies the policy files and your classifier definitions from the default branch. However, [text that a pull request's author writes](/docs/en/approvals-classifiers#what-a-classifier-run-can-read-and-change) can still steer a classifier's answer.

Where a rule's `if`, an override's `if`, or a `reuse` condition reads an answer, a steered answer can lower what the pull request needs. To ask for one person who isn't an author on every path, [add this rule](#ask-for-a-person-who-isn’t-an-author).

## Related resources

* [Set up Claude Approvals](/docs/en/approvals-setup): enforce a policy and require the **Claude Approvals** check
* [Claude Approvals policy file reference](/docs/en/approvals-policy): seats, people lists, and protected files
* [Claude Approvals classifiers](/docs/en/approvals-classifiers): what a classifier's run can read and change