# Claude Approvals policy file reference
Source: https://code.claude.com/docs/en/approvals-policy

Reference for the Claude Approvals policy file, `.claude/approvals.yml`: its keys, how rules combine, how approvals count, and an example policy.

A policy file, `.claude/approvals.yml`, tells [Claude Approvals](/docs/en/approvals) who has to approve a pull request and when Claude may approve it.

> [!NOTE]
>
> To find out what the title of the **Claude Approvals** check on your pull request means, see [Work with Claude Approvals on a pull request](/docs/en/approvals-pull-requests).

## How a policy file works

A policy file is a list of rules. In each rule, you name files under the `paths` key and say what a pull request that changes them needs, such as how many people have to approve.

This example is the starter policy from [Set up Claude Approvals](/docs/en/approvals-setup#let-claude-approve-when-code-review-passes). Once you enforce it, a change needs two people, or one person when Claude's review passes:

```yaml theme={null}
# .claude/approvals.yml
version: 1
mode: observe
rules:
  - purpose: "A change takes two people. When Claude's review passes, one is enough and Claude approves."
    paths: ["**"]
    verdict: { claude: comments, seats: 2 }
    override:
      - { if: "claude/code_review = pass", verdict: { claude: approves, seats: 1 } }
  - purpose: "A change in a .claude folder takes two people."
    paths: ["**/.claude/**"]
    nested: inherit
    verdict: { claude: comments, seats: 2 }
```

These lines set what the policy does:

| Line | What it does |
| :- | :- |
| [`mode: observe`](#top-level-keys) | The **Claude Approvals** check shows what the rules would decide. Delete the line to enforce them |
| [`paths: ["**"]`](#paths) | The first rule matches every file |
| [`verdict`](#verdict) | Two people have to approve, and [the author can count as one](#whether-a-pull-request’s-author-counts). Claude comments |
| [`override`](#override) | While [`claude/code_review`](/docs/en/approvals-classifiers#classifiers-anthropic-provides) reads `pass`, one person, who can be the author, is enough and Claude can approve |
| `paths: ["**/.claude/**"]` | The second rule matches the files under any `.claude/` directory, which include the policy file |
| [`nested: inherit`](#policy-files-in-subdirectories) | Once you enforce the policy, the second rule stays in force in subdirectories that have their own policy file |

Once you enforce the policy, a change to a file under `.claude/` still needs two people when Claude's review passes. The file matches both rules, and Approvals [takes the strictest of the verdicts that apply](#how-rules-combine-into-one-verdict).

## Where to put a policy file

Save the policy file as `.claude/approvals.yml` in your repository's root, and merge it into the default branch. Approvals reads policy files from the default branch, so the file's rules apply once it's merged.

You can also name the file `.claude/approvals.yaml`, which Approvals reads when the `.yml` file is absent.

### When a change to a policy file takes effect

When you change a policy file in a pull request, Approvals evaluates that pull request with the rules on the default branch.

Once the change merges, new pull requests get the new rules, and open ones get them at their next evaluation. Approvals can keep reading the earlier copy for a few minutes after the merge. To evaluate an open pull request now, comment [`@claude approvals rerun`](/docs/en/approvals-pull-requests#comment-commands-for-approvals).

### Policy files in subdirectories

To give a directory its own rules in addition to the root policy file, add a `.claude/approvals.yml` inside it, such as `services/billing/.claude/approvals.yml`.

For each changed file, Approvals walks up from that file's directory. The deciding policy file is the first enforcing one that covers the changed file and contains a rule with a `verdict` key that [applies](#how-rules-combine-into-one-verdict) to that file.

* **The nearest policy file decides**: it can ask for less than the root policy file. Rules marked `nested: inherit` in the policy files above it still count. A parent policy file can [bypass it](#how-rules-combine-into-one-verdict) with `nested: bypass`
* **`paths` start at the directory**: in `services/billing/.claude/approvals.yml`, write `api/**` to match the files under `services/billing/api/`
* **`locals` reach down**: in a policy file, you can use the locals of the policy files above it
* **Each policy file has its own `mode`**: while the root policy file observes, none of its rules count under a directory's enforcing policy file, the `nested: inherit` rules included
* **Some custom classifiers go only under `advisory`**: this applies to a classifier whose [`tools`](/docs/en/approvals-classifiers#tools) list `reviewers` or `labels`, or that has an [input](/docs/en/approvals-classifiers#inputs) with no `merge`. List such a classifier in an enforced rule with no `if`. If a rule reads its result, the check on pull requests under a directory's policy file can show **Cannot evaluate: classifier outside advisory**
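
As a minimal sketch, a directory's policy file could look like the following. The `acme/billing` team is a hypothetical name.

```yaml theme={null}
# services/billing/.claude/approvals.yml
version: 1
rules:
  - purpose: "A billing API change takes one billing owner who isn't an author."
    paths: ["api/**"]  # matches the files under services/billing/api/
    verdict:
      claude: comments
      # acme/billing is a hypothetical team
      seats: [{ count: 1, from: [acme/billing, "!pr/authors"] }]
```

This file doesn't cover anything outside `api/`, so for other files in `services/billing/`, Approvals keeps walking up to the next policy file.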

## Policy file syntax

Follow this syntax in every part of a policy file:

* **Keys and fixed values**: write keys, and fixed values such as `observe` and `approves`, in lower case. Approvals refuses a file that has an unknown key
* **Purposes, patterns, and conditions**: put double quotes around every purpose, `paths` pattern, and condition
* **`!` items**: put double quotes around each `"!"` item outside a condition, and single quotes around one inside a condition. Approvals refuses a file that has an unquoted `!` item
* **YAML**: keep the file to one YAML document, or Approvals refuses the file. Anchors, aliases, and `!!` tags get at least a warning
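
This sketch puts the quoting rules side by side in one rule. The `src/` paths are hypothetical.

```yaml theme={null}
# in .claude/approvals.yml, under rules
  - purpose: "A source change takes two people, or one if no author is an intern."
    # Hypothetical paths. Outside a condition, a "!" item takes double quotes
    paths: ["src/**", "!src/generated/**"]
    verdict: { claude: comments, seats: 2 }  # keys and fixed values in lower case
    override:
      # Inside a condition, a "!" item takes single quotes
      - { if: "ALL pr/authors = [humans, '!acme/interns']", verdict: { seats: 1 } }
```

The quotes matter to YAML itself: an unquoted value that starts with `!` is read as a tag, and one that starts with `*` is read as an alias.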

## Top-level keys

Write these keys at the top level of the file:

| Key | Required | Values | Default | Description |
| :- | :- | :- | :- | :- |
| `version` | Yes | `1` | | The schema version, as a bare number |
| `rules` | Yes | List of [rules](#rule-keys) | | Write them in any order |
| `mode` | No | `enforce`, `observe` | `enforce` | `observe` shows what the rules would decide and applies to every rule in the file. See [Approvals in observe mode](/docs/en/approvals-pull-requests#approvals-in-observe-mode) |
| `nested` | No | `overwrite`, `inherit`, [`bypass`](#organization-rules-and-repository-rules) | `overwrite` | The default for this file's rules. See [Policy files in subdirectories](#policy-files-in-subdirectories) |
| `run` | No | `sequential`, `parallel` | `sequential` | The default for this file's rules. See [When a classifier runs](/docs/en/approvals-classifiers#when-a-classifier-runs) |
| `locals` | No | Map of names to values | | Values to reuse. See [`locals` and `use`](#locals-and-use) |
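
As a sketch, a file that sets all six keys could look like this. The threshold of 50 and the seat counts are assumptions for illustration.

```yaml theme={null}
# .claude/approvals.yml
version: 1        # a bare number, with no quotes
mode: observe     # show what the rules would decide
nested: inherit   # default for this file's rules
run: parallel     # default for this file's rules
locals:
  many: 50        # assumed threshold
rules:
  - purpose: "A change takes two people, and a large change takes three."
    paths: ["**"]
    verdict: { claude: comments, seats: 2 }
    override:
      - { if: "pr/files_changed > @many", verdict: { seats: 3 } }
```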

## Rule keys

To add a rule to your policy file, give the rule the `purpose` and `paths` keys, and at least one of the `verdict`, `advisory`, and `findings` keys.

You can write these keys on a rule:

| Key | Type | Default | Description |
| :- | :- | :- | :- |
| `purpose` | One line of text | Required | Why the rule exists |
| [`paths`](#paths) | List of patterns | Required | The changed files that the rule matches |
| [`verdict`](#verdict) | Map | | What Claude does and who has to approve |
| [`if`](#if) | Condition | `true` | The rule applies only while the condition is true |
| [`override`](#override) | List | | Other verdicts, each under a condition |
| [`advisory`](#advisory) | List of classifiers | | Classifiers to run without making a rule depend on their answers |
| [`reuse`](#reuse) | Condition or map | | Which earlier [approvals](#earlier-approvals-after-a-new-push) and [classifier answers](/docs/en/approvals-classifiers#when-a-classifier-runs) still count after a push that changes the diff |
| [`findings`](#findings) | Map | No list | Who may close a classifier's finding |
| [`use`](#locals-and-use) | List of `"@name"` | | Locals whose keys are copied into the rule |
| `mode` | `enforce`, `observe` | The file's | Only an enforced rule [applies to or covers](#how-rules-combine-into-one-verdict) a file |
| `nested` | `overwrite`, `inherit`, `bypass` | The file's | `inherit` keeps the rule in force under the policy files below. On a rule with a `verdict`, [`bypass`](#organization-rules-and-repository-rules) applies the rule in place of their rules and this file's `overwrite` rules |
| `run` | `sequential`, `parallel` | The file's | Whether the rule's own classifiers start in turn or together |
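
One use of a rule-level `mode` is to keep a new rule out of the verdict while the rest of the file is enforced. In this sketch, the `migrations/` path is hypothetical.

```yaml theme={null}
# in .claude/approvals.yml, under rules, in a file that enforces
  - purpose: "Every change takes one person."
    paths: ["**"]
    verdict: { claude: comments, seats: 1 }  # takes the file's mode
  - purpose: "Trial: a migration takes two people."
    paths: ["migrations/**"]  # hypothetical path
    mode: observe             # this rule neither applies to nor covers a file
    verdict: { claude: comments, seats: 2 }
```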

### `paths`

Write each pattern as a path from the directory that holds the `.claude` folder. A moved file counts at its old path and its new one.

| Pattern | Matches |
| :- | :- |
| `*` | Any characters within one file or folder name |
| `**` | Any number of folders, dot folders too. It has to be a whole segment, as in `**/*.go` |
| `{a,b}`, `[ab]`, `?` | Alternatives, one character of a set, and any one character |
| `infra/**` | Every file in the folder. A bare `infra` matches no file in it, and `infra/` is refused |
| `*.md` | Markdown files beside the policy file's `.claude` folder. For any depth, write `**/*.md` |
| `"!docs/**"` | Takes the files out of this rule only. A rule needs at least one pattern with no `!` |
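
This sketch combines several of these patterns in one rule. The file types and folders are hypothetical.

```yaml theme={null}
# in .claude/approvals.yml, under rules
  - purpose: "Code and infrastructure changes take two people."
    paths:               # hypothetical file types and folders
      - "**/*.{go,ts}"   # Go and TypeScript files at any depth
      - "infra/**"       # every file in the infra folder
      - "!docs/**"       # taken out of this rule only
    verdict: { claude: comments, seats: 2 }
```

A file such as `docs/example.go` drops out of this rule, but another rule can still match it.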

### `if`

Write a condition as `true`, `false`, or one double-quoted string with a fact's or a classifier's name on the left, such as `"pr/files_changed > 50"`.

* **Operators**: `=`, `!=`, `<`, `<=`, `>`, `>=`
* **Joining**: `AND` and `OR` in capitals. Use parentheses to mix the two.
* **Lists**: write `ANY` or `ALL` before `pr/authors` and `pr/approved_by`. To test for an empty list, omit both, as in `"pr/approved_by = empty"`.
  * **The condition makes the verdict lighter**: use `ALL pr/authors`. With `ANY`, one listed author relaxes the rule for everyone else's commits.
  * **The condition makes the verdict stricter**: use `ANY pr/authors`. With `ALL`, one unlisted author switches the condition off.
* **Quotes**: single quotes around a login, a branch pattern, or a whole `!` item in a [list of people](#people-lists), as in `"ANY pr/authors = [humans, '!acme/interns']"`. No quotes around a team, a `bot:` name, or a fact without a `!`, as in `"ALL pr/authors = ['ana-acme', acme/payments]"`
* **Classifiers**: `claude/code_review = pass`, `repo/change_risk <= medium`, and the other forms under [Read a classifier's answer from a rule](/docs/en/approvals-classifiers#read-a-classifier’s-answer-from-a-rule)
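
This sketch shows the choice between `ANY` and `ALL`. The path and the seat counts are assumptions for illustration.

```yaml theme={null}
# in .claude/approvals.yml, under rules
  - purpose: "A payments change takes two people, adjusted by who wrote it."
    paths: ["services/payments/**"]          # assumed path
    verdict: { claude: comments, seats: 2 }  # assumed seat counts throughout
    override:
      # Stricter: one listed author is enough to trigger it
      - { if: "ANY pr/authors = acme/interns", verdict: { seats: 3 } }
      # Lighter: every author has to be listed
      - { if: "ALL pr/authors = acme/payments", verdict: { seats: 1 } }
```

The stricter override comes first because the first true override applies.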

A fact comes from the pull request or its repository:

| Fact | Example | Holds |
| :- | :- | :- |
| `pr/files_changed`, `pr/files_added`, `pr/files_removed` | `"pr/files_changed > 50"` | Counts over the whole pull request |
| `pr/diff_lines` | `"pr/diff_lines <= 20"` | Changed lines in the whole pull request. One binary file, such as an image, can put the count above any number that you set |
| `rule/files_changed`, `rule/files_added`, `rule/files_removed` | `"rule/files_changed = pr/files_changed"` | Counts among the files that this rule's `paths` match |
| `pr/authors` | `"ALL pr/authors = bot:dependabot"` | The [known authors](#whether-a-pull-request’s-author-counts): accounts that wrote or pushed a commit, and the account that opened the pull request. For commits from cloud sessions, see [People lists](#people-lists) |
| `pr/opened_by` | `"pr/opened_by = acme/release"` | The account that opened the pull request. After someone else pushes to a bot's pull request, an override on `pr/opened_by = bot:dependabot` stops lowering what the rule asks for |
| `pr/approved_by` | `"ANY pr/approved_by = acme/security"` | Accounts with write access that approved the current diff, except authors and Claude. A bot counts only if the [people list](#people-lists) on the right of the condition includes it. Also takes `= empty` and `!= empty`, with no `ANY` or `ALL` |
| `pr/base` | `"pr/base = 'release/**'"` | The branch that the pull request targets |
| `settings/repo_visibility` | `"settings/repo_visibility = public"` | The repository's visibility: `public`, `internal`, or `private` |
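
Comparing a `rule/` count with a `pr/` count can test whether a pull request changes only the files that one rule matches. This sketch assumes that an override's `if` reads the `rule/` facts of the rule that holds it.

```yaml theme={null}
# in .claude/approvals.yml, under rules
  - purpose: "A docs change takes two people, or one if it's small and docs-only."
    paths: ["docs/**"]
    verdict: { claude: comments, seats: 2 }
    override:
      # Assumption: rule/files_changed counts the files under docs/ here
      - if: "rule/files_changed = pr/files_changed AND pr/diff_lines <= 20"
        verdict: { seats: 1 }
```

If another rule also applies to those files, its verdict still counts.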

If you give a rule an `if` key, add a second rule for the same files, with a `verdict` key and no `if` key. The second rule still [applies](#how-rules-combine-into-one-verdict) when the condition is false.

In this example, a pull request that touches `src/` takes two people if it changes more than 50 files, and one person otherwise. Both rules apply to a large change, and the stricter verdict wins:

```yaml theme={null}
# in .claude/approvals.yml, under rules
  - purpose: "A large change takes two people."
    paths: ["src/**"]
    if: "pr/files_changed > 50"
    verdict: { claude: comments, seats: 2 }
  - purpose: "Every change takes one person."
    paths: ["src/**"]
    verdict: { claude: comments, seats: 1 }
```

### `verdict`

To set what Claude does and who has to approve, write the `claude` and `seats` keys in a rule's `verdict` map:

| Field | Values | Description |
| :- | :- | :- |
| `claude` | `approves` | Claude can post an approving review once the **Claude Approvals** check passes, if [every rule that applies says so and every changed file is covered](#how-rules-combine-into-one-verdict) |
| `claude` | `comments` | Claude withholds its approval |
| `claude` | `blocks` | The check fails. Omit the `seats` key |
| `seats` | `0` to `16`, or a list of up to eight sets | How many [accounts](#how-people’s-approvals-are-counted) the rule requires. The author [can be one of them](#whether-a-pull-request’s-author-counts) |
| `max_age` | A whole number and `s`, `m`, `h`, or `d`, from `1m` to `83d` | How long an evaluation's results count. After that, the check fails with the title **Results are older than the policy allows** |

To choose who counts, write the `seats` key as a list of sets, and give each set these keys:

* **`count`**: how many accounts the set requires, from `1` to `16`
* **`from`**: a [people list](#people-lists) of the accounts that count

The form `seats: N` is short for `seats: [{ count: N, from: humans }]`. Every set has to reach its count, and one person can count in several sets.
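
This sketch uses two sets and a `max_age`. The `auth/` path and the seven-day limit are assumptions for illustration.

```yaml theme={null}
# in .claude/approvals.yml, under rules
  - purpose: "An auth change takes two people, one of them from security."
    paths: ["auth/**"]  # hypothetical path
    verdict:
      claude: comments
      seats:
        - { count: 2, from: humans }
        - { count: 1, from: [acme/security, "!pr/authors"] }
      max_age: 7d       # assumed limit
```

Because one person can count in several sets, two people can meet both sets if one of them is on `acme/security` and isn't an author.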

### People lists

A people list names accounts. Write one as a set's `from` under [`seats`](#verdict), or under [`findings`](#findings), as one item or as a list in brackets. Only accounts with write access to the repository count.

| Item | Means |
| :- | :- |
| `humans` | Every person, authors included, and every machine user, which is a user account that a script or an agent drives. Excludes the `claude` account, which Claude's cloud sessions commit as |
| `bots` | Every bot and GitHub App, Claude's apps and `github-actions` included |
| `everyone` | `humans` and `bots` together. Write it alone, with no brackets |
| `nobody` | Nobody. Write it alone, under `findings` only |
| `ana-acme` | One login. In a condition, put it in single quotes |
| `acme/payments` | A team of the repository's GitHub organization |
| `bot:dependabot` | One bot, with no `[bot]` suffix. `bot:claude` means Claude's apps |
| `pr/authors`, `pr/opened_by` | The accounts that the fact holds |
| `"!pr/authors"` | Takes accounts away. Quote it, with single quotes in a condition, and put it beside an item with no `!` |
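
As a sketch, a set can mix a team, a login, and an exclusion, or name a single item with no brackets. The counts are assumptions for illustration.

```yaml theme={null}
# in .claude/approvals.yml, on a rule
    verdict:
      claude: comments
      seats:  # assumed counts
        # The team and one login, minus the known authors
        - { count: 1, from: [acme/payments, ana-acme, "!pr/authors"] }
        # One item, with no brackets
        - { count: 2, from: humans }
```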

If a set's `from` list includes Claude, for example through `bots`, `everyone`, or `bot:claude`, and every applicable verdict says `approves`, Approvals can count Claude toward that set. The **Claude Approvals** check can then pass without human review.

In a [condition](#if) on `pr/authors`, `bot:claude` can match Claude's apps. On github.com, it can also match commits that a [cloud session](/docs/en/claude-code-on-the-web) made and signed. With `ALL`, the list also has to include every other account in `pr/authors`, such as the person who opened the pull request. The condition then matches pull requests that those accounts wrote without Claude too.

> [!WARNING]
>
> Anyone with write access can have a cloud session commit code of their choice, and that commit can match `bot:claude`. Approvals can't tell whose cloud session made a commit.

### `override`

An override changes its rule's verdict while the override's own `if` is true. Approvals reads the `override` list from the top, and the first true override applies.

| Key | Required | Description |
| :- | :- | :- |
| `if` | Yes | A [condition](#if) |
| `verdict` | At least one of these three | Each field that you write here replaces the rule's. `seats` is replaced as a whole |
| `reuse`, `findings` | At least one of these three | Replaces the rule's whole value |
| `purpose`, `use` | No | As on a rule. Here `use` can copy `verdict` and `findings` |

When an override's `if` reads a classifier, the **Claude Approvals** check normally waits for the classifier's run:

* **The run is still going**: the check stays in progress. It can finish early when the approvals already meet every verdict that the rule could still pick, unless the classifier's `tools` list [`reviewers`](/docs/en/approvals-classifiers#reviewers). With a policy file in a subdirectory, [list such a classifier only under `advisory`](#policy-files-in-subdirectories)
* **You [reran one classifier](/docs/en/approvals-pull-requests#rerun-one-classifier)**: its earlier answer can count until the new one arrives
* **The run ended with no answer**: Approvals stops reading at that override and applies the rule's own verdict, so put the strict verdict on the rule

To catch a missing answer, add an override whose condition tests the classifier for `= error` or `= incomplete`. Put it above the overrides that read the answer.
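
A minimal sketch of that ordering follows. The seat requirements are assumptions for illustration.

```yaml theme={null}
# in .claude/approvals.yml, under rules
  - purpose: "A change takes two people, or one when Claude's review passes."
    paths: ["**"]
    verdict: { claude: comments, seats: 2 }  # the strict verdict sits on the rule
    override:
      # First: no answer. Assumed requirement: two people who aren't authors
      - if: "claude/code_review = error OR claude/code_review = incomplete"
        verdict: { seats: [{ count: 2, from: [humans, "!pr/authors"] }] }
      # Second: the override that reads the answer
      - if: "claude/code_review = pass"
        verdict: { claude: approves, seats: 1 }
```

The missing-answer override asks for more than the rule does, so a missing answer doesn't lower the requirement.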

> [!WARNING]
>
> A pull request's author can force a classifier's result to `error` or `incomplete`, even after an answer such as `fail`.

In a rule's own `if`, a comparison against a classifier that gave no answer fails the check, regardless of who approves, unless another part of the condition settles the result.

### `advisory`

To run classifiers without making a rule depend on their answers, list their names or calls under `advisory`, such as `[claude/code_review, repo/change_risk]`.

To keep Code Review's automatic reviews, list `claude/code_review` under `advisory`, or read it in an `if`, in a rule that matches the files you want reviewed. If a rule that names a classifier has an `if` or is in observe mode, give the rule a `verdict`.

You can be billed for the classifiers that you list under `advisory`:

* **A `repo/` classifier**: each [run](/docs/en/approvals-classifiers#when-a-classifier-runs) is billed
* **`claude/code_review`**: you can be [billed for a review at each push](/docs/en/approvals-setup#what-approvals-costs), even where Code Review is off or [set to review less often](/docs/en/code-review-setup#set-when-reviews-run)

To let Approvals reuse a classifier's earlier review or answer after a push, write a condition for that classifier under [`reuse`](#reuse) in an enforced rule. Some pushes can still get a new, billed review.

### `reuse`

Use the `reuse` key to say which earlier approvals and classifier answers continue to count after a push that changes the diff. In its condition, you can read the [`claude/diff`](/docs/en/approvals-classifiers#classifiers-anthropic-provides) classifier, which rates how much the pull request changed since an approval or an earlier answer.

This example can keep people's approvals when that rating is `trivial` or `same_intent` and Claude's review of the new commit passes:

```yaml theme={null}
# in .claude/approvals.yml, on a rule
    reuse:
      seats: "claude/diff <= same_intent AND claude/code_review = pass"
```

Write `reuse` in one of these forms:

| Form | Can keep |
| :- | :- |
| `seats: <condition>`, in a `reuse` map | People's approvals |
| `<classifier>: <condition>`, in a `reuse` map | That classifier's earlier answer |
| `reuse: <condition>` | People's approvals, and earlier answers from the classifiers that the rule reads or lists under `advisory` |
| `reuse: false` | Nothing, once a push changes one of the rule's files, except [what can still count after a push](#what-can-still-count-after-a-push) |

To remove the rule's `reuse` value in an override, write `reuse: unset`.
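
This sketch writes both map forms on one rule and removes them for release branches. The choice of conditions is an assumption for illustration.

```yaml theme={null}
# in .claude/approvals.yml, under rules
  - purpose: "A change takes two people. Small pushes can keep earlier results."
    paths: ["**"]
    verdict: { claude: comments, seats: 2 }
    advisory: [claude/code_review]
    reuse:  # assumed conditions
      seats: "claude/diff <= same_intent"          # people's approvals
      claude/code_review: "claude/diff = trivial"  # the earlier review
    override:
      # Remove the rule's reuse value when the target is a release branch
      - { if: "pr/base = 'release/**'", reuse: unset }
```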

Before you rely on `reuse`, check these cases:

* **Every rule that matches the files**: write the `reuse` key on each of them
* **When `claude/diff` gives no answer**: a condition that reads it keeps nothing
* **After a dismissal or a force-push**: if the rules on the changed files use the condition from this section's first example, an approval stops counting when GitHub dismisses it at a push. It also stops counting after a force-push that changes the diff and replaces the approved commit, as a rebase, amend, or squash does. You can keep those approvals with a `seats` condition whose only classifier is `claude/diff`, such as `"claude/diff <= same_intent"`.
* **Protected files**: if your `reuse` key keeps approvals, a pull request's author can get an approval, then edit a [protected file](#protected-files) and merge that edit without human review. To stop the earlier approval from counting, [add a rule for that file](#stop-reusing-approvals-after-a-protected-file-changes).
* **Earlier authors count too**: if your `reuse` key keeps approvals, authors who [counted without approving](#whether-a-pull-request’s-author-counts) at an earlier commit can continue to count. Two such authors can meet `seats: 2` without anyone approving. To prevent that, exclude authors in the rule's verdict and overrides, as in `seats: [{ count: 2, from: [humans, "!pr/authors"] }]`.
* **Pushes to other files**: once a policy file has a `reuse` key, a person's approval can still count after a push that changes only files where it couldn't count. Files whose rules name only other approvers are one example.
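
As a sketch, this rule addresses two of these cases: its condition reads only `claude/diff`, and its verdict excludes authors. The `src/` path is an assumption.

```yaml theme={null}
# in .claude/approvals.yml, under rules
  - purpose: "A source change takes two reviewers. Small pushes can keep approvals."
    paths: ["src/**"]  # assumed path
    verdict:
      claude: comments
      # Authors can't fill these seats, at this commit or an earlier one
      seats: [{ count: 2, from: [humans, "!pr/authors"] }]
    reuse:
      seats: "claude/diff <= same_intent"  # claude/diff is the only classifier
```

Any other rule that matches these files needs its own `reuse` key.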

#### What can still count after a push

Even if your policy file omits the `reuse` key or sets it to `false`, some approvals and answers can still count after a push, including:

* Earlier approvals and answers, if the push changes only files that no rule [matches](#how-rules-combine-into-one-verdict)
* An [approval](#earlier-approvals-after-a-new-push), a Code Review pass, or a `repo/` or `org/` classifier's answer, if the diff returns to the version that it was given on

### `findings`

A classifier can report findings as review threads, and a condition can read the severity of the open ones as `.severity`. Use the `findings` key to say who may close a finding, by resolving its thread or with [`@claude approvals resolve`](/docs/en/approvals-pull-requests#comment-commands-for-approvals).

A person can lower `.severity` by resolving a finding only if a rule's `findings` key lists who may close findings.

> [!WARNING]
>
> Listed users can lower `.severity` and pass a failed review by closing findings with nothing fixed. Keep your `findings` lists short.

This example lets the `acme/leads` team close Code Review's findings, excluding the pull request's authors:

```yaml theme={null}
# in .claude/approvals.yml, on a rule with no if, beside verdict
    findings:
      resolution:
        claude/code_review: [acme/leads, "!pr/authors"]
```

Under the `findings` key, write a `resolution` key with one of these values:

| Value | Meaning |
| :- | :- |
| A [people list](#people-lists) | One list for every classifier's findings. `resolution: humans` lets people with write access close them, the author included |
| A map of classifier names to lists | A list for each classifier |
| A list of sets, each `{ if, from }` | Each set's `if` condition can read `finding/severity`, as in `{ if: "finding/severity >= high", from: acme/leads }`. When your conditions read only `finding/severity`, the first set whose condition is true decides. End with a set that omits the `if` key |
| `nobody` | A person's resolve alone leaves the finding open. A classifier can close its own findings |
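
This sketch uses the list-of-sets form. Who sits in each set is an assumption for illustration.

```yaml theme={null}
# in .claude/approvals.yml, on a rule with no if, beside verdict
    findings:
      resolution:  # assumed membership for each set
        # Findings rated high or above: leads who aren't authors
        - { if: "finding/severity >= high", from: [acme/leads, "!pr/authors"] }
        # Everything else: the last set omits the if key
        - { from: [humans, "!pr/authors"] }
```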

To choose who can close findings, write the `findings` key on a rule that meets these conditions:

* It omits the `if` key
* It [covers](#how-rules-combine-into-one-verdict) the finding's file
* It's in the [policy file that decides](#policy-files-in-subdirectories) for that file

A person's resolve alone closes a finding only if every list that applies to that file includes them.

A failed `claude/code_review` is one answer for the whole pull request. Check the lists for every changed file under a rule that compares that answer, as in `claude/code_review = pass`:

* **Every file's lists admit the person who resolves**: once every Important finding of the review is closed, it can read `pass`, with no new review
* **One file's lists don't admit the person who resolves, or that file has `nobody` or no list**: that person's resolve leaves the review `fail`. Write a list for that file that admits the person
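
One way to give every file a list is to write `findings` on the same catch-all rule that compares the answer. This sketch assumes a single root policy file with no other `findings` lists.

```yaml theme={null}
# in .claude/approvals.yml, under rules
# Assumption: no subdirectory policy files and no other findings lists
  - purpose: "A change takes two people, or one when Claude's review passes."
    paths: ["**"]  # no if key, so the rule can hold the findings list
    verdict: { claude: comments, seats: 2 }
    override:
      - { if: "claude/code_review = pass", verdict: { claude: approves, seats: 1 } }
    findings:
      resolution:
        claude/code_review: [acme/leads, "!pr/authors"]
```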

### `locals` and `use`

To reuse a value, name it under `locals` at the top of the policy file. Then write `"@name"` where the value belongs, or copy a whole map into a rule with `use`.

In this example, `payments_owner` names one set of people, and `strict` names a whole verdict that the first rule copies with `use`:

```yaml theme={null}
# .claude/approvals.yml
version: 1
locals:
  payments_owner: { count: 1, from: [acme/payments, "!pr/authors"] }
  strict:
    verdict: { claude: comments, seats: [{ count: 2, from: humans }, "@payments_owner"] }
rules:
  - purpose: "The payments API takes two people, one of them a payments owner."
    paths: ["services/payments/api/**"]
    use: ["@strict"]
  - purpose: "Everything else takes two people."
    paths: ["**"]
    verdict: { claude: comments, seats: 2 }
```

Check what a local can hold and where you can use it:

* **What a local holds**: text, a number, `true` or `false`, a list, or one map
* **As a whole value**: write `"@name"` as the value of `paths`, a people list, `seats`, `verdict`, or `override`
* **As a list item**: write `"@name"` as one item of `paths`, a people list, or `seats`
* **Inside a condition**: write the name unquoted, as in `"pr/files_changed > @many"`

The `use` key follows these rules:

* **Keys it copies**: `verdict`, `override`, `if`, `paths`, `reuse`, `advisory`, and `findings`
* **Values you set on the rule**: replace the copied ones key by key inside `verdict`, `findings`, and a `reuse` map, and as a whole for any other key
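
This sketch shows the key-by-key replacement inside `verdict`. The local name `standard` and its values are hypothetical.

```yaml theme={null}
# .claude/approvals.yml
version: 1
locals:
  standard:  # hypothetical local
    verdict: { claude: comments, seats: 2, max_age: 7d }
rules:
  - purpose: "Every change uses the standard verdict."
    paths: ["**"]
    use: ["@standard"]
  - purpose: "An infrastructure change takes three people."
    paths: ["infra/**"]
    use: ["@standard"]
    verdict: { seats: 3 }  # replaces seats only
```

The second rule keeps the copied `claude` and `max_age` values and replaces only `seats`.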

## How rules combine into one verdict

Approvals takes the strictest of the verdicts that apply: `blocks` outranks `comments`, which outranks `approves`, and every rule's `seats` requirement has to be met.

Which verdicts apply depends on whether a rule matches, applies to, or covers a changed file:

* **Matches**: the rule's `paths` list includes the file and no `"!"` item takes it out
* **Applies**: the rule matches, its [`mode`](#rule-keys) is `enforce`, and its `if` condition is true or absent
* **Covers**: the rule matches, its `mode` is `enforce`, and it has a `verdict`. It covers the file whatever its `if` condition says, unless that condition excludes the repository's visibility

Approvals picks a policy file, then rules, then verdicts:

1. **The policy file**: for each changed file, the [nearest enforcing one](#policy-files-in-subdirectories) that covers it and contains a rule with a `verdict` key that applies.
2. **The rules**: the ones that apply to each changed file, in that policy file or marked `nested: inherit` in a policy file higher up. If a [`nested: bypass`](#rule-keys) rule with a `verdict` applies, it bypasses the `overwrite` rules in that rule's policy file and all rules in the policy files below it.
3. **Each rule's verdict**: its own, or its first true [`override`](#override).
4. **One verdict for the pull request**: the strictest across all changed files. One person can count in several rules, and results expire at the shortest [`max_age`](#verdict).
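
To trace these steps, take this sketch of a root policy file and a pull request that changes `src/app.go` and `infra/main.tf`. The `acme/platform` team, the second file name, and the `max_age` values are hypothetical.

```yaml theme={null}
# .claude/approvals.yml
version: 1
rules:
  - purpose: "A change takes one person, and Claude can approve."
    paths: ["**"]        # applies to both changed files
    verdict: { claude: approves, seats: 1, max_age: 14d }  # assumed limit
  - purpose: "An infrastructure change takes a platform engineer."
    paths: ["infra/**"]  # applies to infra/main.tf only
    verdict:
      claude: comments
      seats: [{ count: 1, from: acme/platform }]  # hypothetical team
      max_age: 3d        # assumed limit
```

By the steps above, `comments` outranks `approves`, so Claude withholds its approval. One person on `acme/platform` can meet both `seats` requirements, and the results expire after three days.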

Under an enforced policy, these cases end another way:

| Case | What happens |
| :- | :- |
| No rule covers a changed file | Approvals sets requirements for the covered files only, but can still require one person for a [protected file](#protected-files) |
| No rule covers any changed file | Normally no check appears. If GitHub requires the check on the default branch, it normally ends neutral, with the title **Nothing ran, not blocking: no file is covered**. GitHub counts that as passing |
| The `if` condition is false in every rule that covers a changed file, and the file isn't [protected](#who-has-to-approve-a-change-to-a-protected-file) | The check fails, with a title such as **No rule applies to "src/app.go"** |
| A file moves between a path that rules cover and one that they don't | Claude comments that Approvals did not run. If GitHub requires the check, you need permission to bypass that requirement to merge |

To avoid these cases, cover every path with root rules that omit the `if` key, as the first rule of the [starter policy](#how-a-policy-file-works) does.

## How people's approvals are counted

An approval can count when an account with write access gives it in a GitHub review or an [`@claude approve`](/docs/en/approvals-pull-requests#comment-commands-for-approvals) comment. It has to be on the latest commit, or on an earlier one that [still counts](#earlier-approvals-after-a-new-push).

### Whether a pull request's author counts

If a person with write access opened the pull request, the author can count as one of the required approvers without approving, in a [`seats` set](#verdict) that includes them. The author can meet `seats: 1` alone, except on [a fork's or an outside contributor's pull request](/docs/en/approvals-pull-requests#pull-requests-from-forks-and-outside-contributors).

The author who counts can be a person, a bot, or a machine user:

* **Person**: at the commit that the pull request was opened with, the person who opened it can count. After a later push, the person who both wrote and pushed the latest commit can count.
* **Person who pushes from a cloud session**: on a pull request that you opened, you can still count unless the pull request changes a [protected file](#protected-files). The [cloud session](/docs/en/claude-code-on-the-web) has to make and sign the latest commit, and push it with your github.com account.
* **Bot**: as an author, a bot counts without approving only in a set that includes it, on a pull request that it opened and whose latest commit it pushed.
* **Machine user**: an agent that works under a user account other than `claude` can count as a person does. It can be the one person that a [protected file](#protected-files) needs.

#### Exclude authors or a machine user

To keep accounts out of a [`seats` set](#verdict), list them with `"!"`:

* **Authors**: write `seats: [{ count: 1, from: [humans, "!pr/authors"] }]`.
* **A machine user**: take its login out of the rule's set, as in `[humans, "!acme-ci"]`. For protected files, put that set in a rule whose `paths` name them, marked `nested: inherit`.
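
This sketch excludes both on a few protected files. The choice of paths is an assumption, and `acme-ci` stands for your machine user's login.

```yaml theme={null}
# in .claude/approvals.yml, under rules
  - purpose: "A change to review settings takes a person who isn't an author."
    paths: ["**/.claude/**", "REVIEW.md", "**/CODEOWNERS"]  # assumed selection
    nested: inherit  # stays in force under subdirectory policy files
    verdict:
      claude: comments
      # Replace acme-ci with your machine user's login
      seats: [{ count: 1, from: [humans, "!acme-ci", "!pr/authors"] }]
```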

The `"!pr/authors"` item excludes the known authors, meaning the accounts that GitHub names as having written or pushed a commit or opened the pull request. On a [fork's pull request](/docs/en/approvals-pull-requests#pull-requests-from-forks-and-outside-contributors), Approvals can miss who pushed.

When you exclude the known authors, these people can still approve:

* Someone named only in a `Co-authored-by` line
* Someone whose agent wrote and pushed the commits and opened the pull request under another account

### Earlier approvals after a new push

A new push affects earlier approvals in these ways:

* **The diff's text matches the approved version**: an earlier approval that GitHub hasn't dismissed can count
* **The diff's text differs from the approved version**: earlier approvals can stop counting. To keep some of them, write the [`reuse`](#reuse) key in the policy

Approvals normally [asks GitHub to dismiss](/docs/en/approvals-github-rules#required-reviews-and-codeowners) Claude's own approval when it evaluates the push, and Claude approves the new commit only if the **Claude Approvals** check passes again.

## Protected files

A protected file is Approvals' term for a file that controls how pull requests are reviewed, such as the policy file itself. An edit to one can weaken the review of later pull requests.

If a rule covers a protected file, Approvals [requires a person](#who-has-to-approve-a-change-to-a-protected-file) on a change to that file. The list of protected files is built in:

* **Policy and classifier files**: every policy file, and everything under `.claude/classifiers/`
* **Review instructions**: `REVIEW.md` at the repository's root
* **Git files**: `.gitmodules`, `.gitattributes`, symlinks, and submodule pointers
* **Code owners**: any file named `CODEOWNERS`

Don't rely on other files being protected. Write a rule for the ones that matter to you, such as the `.github` folder, `CLAUDE.md`, `AGENTS.md`, `.mcp.json`, and the rest of the `.claude` folder.
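
One way to write such a rule is sketched here. The seat count, the author exclusion, and the choice to match some files at any depth are assumptions, so adjust them to your needs:

```yaml theme={null}
# in .claude/approvals.yml, under rules
  - purpose: "A change to CI or agent configuration takes a person other than its authors."
    # Assumption: match .github at the root and the other files at any depth
    paths: [".github/**", "**/CLAUDE.md", "**/AGENTS.md", "**/.mcp.json", "**/.claude/**"]
    nested: inherit  # Keep the rule in force under policy files in subdirectories
    # Assumption: one person who isn't a known author is enough
    verdict: { claude: comments, seats: [{ count: 1, from: [humans, "!pr/authors"] }] }
```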

### Who has to approve a change to a protected file

Who has to approve depends on whether a rule covers the file. In each case, the person that Approvals asks for can be the pull request's author:

| Case | Who has to approve |
| :- | :- |
| A rule covers the protected file | At least one person with write access |
| No rule covers the protected file | Possibly one person, or nobody |
| The pull request changes a policy or classifier file in [observe mode](/docs/en/approvals-pull-requests#approvals-in-observe-mode) | Possibly one person |

### Stop reusing approvals after a protected file changes

If your policy [reuses approvals](#reuse), an approval can still count after a push adds a change to a protected file. To stop that approval from counting, add a rule for the protected file to your root policy file. Omit the `reuse` key from that rule only.

In this example, `nested: inherit` keeps the rule in force under [policy files in subdirectories](#policy-files-in-subdirectories):

```yaml theme={null}
# in .claude/approvals.yml, under rules
  - purpose: "Earlier approvals stop counting when a push adds a change to these files."
    paths: ["**/.claude/**", "REVIEW.md", "**/CODEOWNERS", "**/.gitmodules", "**/.gitattributes"]
    nested: inherit
    verdict: { claude: comments, seats: 1 }
```

Because you set `claude: comments`, Claude also [withholds its approval](#when-claude-approves-a-change-to-a-protected-file) from every pull request that changes one of those files. The author alone can meet `seats: 1` unless you [exclude authors](#whether-a-pull-request’s-author-counts) in this rule.

> [!WARNING]
>
> If you have an [organization policy](#organization-policy), add the rule to that policy instead, with `nested: inherit` and `org:` patterns such as `"org:*/REVIEW.md"`. If you add the rule to a repository's policy file, it [can replace a stricter organization rule](#organization-rules-and-repository-rules).
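
As a sketch, the organization version of the rule might look like this, assuming you want it in every repository and your config repository is `claude-config`:

```yaml theme={null}
# in .claude/approvals.yml in claude-config, under rules
  - purpose: "Earlier approvals stop counting when a push adds a change to these files."
    # Assumption: cover every repository. Add "!org:" items to exclude some.
    paths:
      - "org:**/.claude/**"
      - "org:*/REVIEW.md"
      - "org:**/CODEOWNERS"
      - "org:**/.gitmodules"
      - "org:**/.gitattributes"
    nested: inherit  # A repository's rules can't replace this one
    # This rule has no reuse key
    verdict: { claude: comments, seats: 1 }
```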

The rule works once you [enforce the policy](/docs/en/approvals-setup#enforce-your-policy-and-require-claude-approvals) that contains it.

### When Claude approves a change to a protected file

Claude approves a pull request that changes a protected file only if a rule applies to that file and every rule that applies says `approves`. A rule on `"**"` can count. Claude doesn't approve a pull request that changes a `.gitattributes` file, a symlink, or a submodule pointer, whatever the rules say.
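
A minimal sketch, assuming these are the only two rules that apply and using seat counts chosen for illustration, shows how one `comments` verdict withholds Claude's approval:

```yaml theme={null}
# in .claude/approvals.yml, under rules
  - purpose: "One person is enough and Claude can approve."
    paths: ["**"]  # Also matches protected files such as REVIEW.md and CODEOWNERS
    verdict: { claude: approves, seats: 1 }  # Assumption: illustrative seat count
  - purpose: "Claude doesn't approve a change to code owners."
    paths: ["**/CODEOWNERS"]
    verdict: { claude: comments, seats: 1 }  # Assumption: illustrative seat count
```

Under these rules, Claude can approve a change to `REVIEW.md`, because the only rule that applies says `approves`. It doesn't approve a change to a `CODEOWNERS` file, because one of the two rules that apply says `comments`.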

## Organization policy

To apply the same rules across your GitHub organization, put them in an organization policy, a policy file that you keep in one config repository:

1. Create a repository named `claude-config`, and install the [Claude GitHub App](/docs/en/approvals-setup#prerequisites) on all of your organization's repositories. The rules apply only in repositories that have the App installed.

2. Protect the default branch of `claude-config`. Anyone who can push there can change the rules for your other repositories.

3. In `claude-config`, write your rules in `.claude/approvals.yml`. Start each `paths` pattern with `org:` and a repository name or wildcard, as in `"org:*/src/**"`, or `"!org:*/docs/**"` to exclude files.

   If an organization rule uses Code Review or a custom classifier, [you can be billed for runs](/docs/en/approvals-setup#what-approvals-costs) in every repository that the rule matches, even in observe mode.

4. If the rules use a custom classifier, [save it in `claude-config`](#share-locals-and-classifiers-across-repositories). The organization policy can reference it as `repo/<name>`. Your other repositories reference it as `org/<name>`.

5. Merge `.claude/approvals.yml` into the default branch of `claude-config`. Organization policies are on by default, so if the file is invalid, the **Claude Approvals** check fails in your other repositories too, even in observe mode.

These patterns show how to match repositories and their files:

| Pattern | Matches |
| :- | :- |
| `"org:**"` | Every file of every repository |
| `"org:web-*/src/**"` | The top-level `src` folder of repositories whose names start with `web-` |
| `"org:**/.claude/**"` | A `.claude` folder at any depth, in every repository |
| `"!org:sandbox/**"` | Excludes the `sandbox` repository from this rule |
| `"src/**"` | The `src` folder of the config repository alone |

In every repository except `sandbox`, this example asks for two people by default. On a change to `REVIEW.md` or under `.claude/`, it asks for someone from `acme/security` who isn't a known author:

```yaml theme={null}
# .claude/approvals.yml, in claude-config
version: 1
mode: observe  # Remove this line to begin enforcement
rules:
  - purpose: "By default, a change takes two people."
    paths: ["org:**", "!org:sandbox/**"]
    verdict: { claude: comments, seats: 2 }
  - purpose: "A change to the review rules takes someone from security."
    paths: ["org:**/.claude/**", "org:**/REVIEW.md", "!org:sandbox/**"]
    nested: inherit
    verdict: { claude: comments, seats: [{ count: 1, from: [acme/security, "!pr/authors"] }] }
```

After you merge `.claude/approvals.yml`, test the rules and then enforce them:

1. In a repository with no policy file, open a pull request that changes a file the rules match, and look for the **Claude Approvals** check.
2. In `claude-config`, delete the `mode: observe` line if the file has one.
3. [Require the check](/docs/en/approvals-setup#enforce-your-policy-and-require-claude-approvals) in each repository that the rules match.

### Organization rules and repository rules

The organization policy is the parent of each repository's root policy file, so `nested` works as it does in [any parent policy file](#policy-files-in-subdirectories).

To choose which rules win, set `nested` on the organization's rule:

| `nested` | Result |
| :- | :- |
| `overwrite`, the default | If a repository's own rule with a `verdict` applies to a file, Approvals uses that rule, stricter or looser, in place of the organization's rule |
| `inherit` | A pull request has to meet both the organization's rule and the repository's rules |
| `bypass` | If the organization's rule has a `verdict` and applies to a file, it bypasses the repository's rules for that file, including stricter ones and ones marked `inherit`. It also bypasses the organization's `overwrite` rules |
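
To see the difference, consider this sketch of an organization rule and a looser repository rule that both match `src/`. The paths and seat counts are assumptions for illustration:

```yaml theme={null}
# in .claude/approvals.yml in claude-config, under rules
  - purpose: "A change to source code takes two people."
    paths: ["org:*/src/**"]  # Assumption: illustrative path
    nested: inherit  # Or overwrite, or bypass
    verdict: { claude: comments, seats: 2 }
```

```yaml theme={null}
# in a repository's .claude/approvals.yml, under rules
  - purpose: "A change to source code takes one person."
    paths: ["src/**"]  # Assumption: the same folder that the organization rule matches
    verdict: { claude: comments, seats: 1 }
```

With `inherit`, a change under `src/` has to meet both rules, so the organization's two-person requirement stays in force. With `overwrite`, the repository's one-person rule replaces it. With `bypass`, the repository's rule is skipped for those files.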

### Share locals and classifiers across repositories

To use a local or a classifier in several repositories' policy files, merge it into the config repository first:

* **[Locals](#locals-and-use)**: define the local in the organization's policy file, then write `"@name"` in a repository's policy file
* **[Custom classifiers](/docs/en/approvals-classifiers#add-a-custom-classifier)**: save the classifier in the config repository's `.claude/classifiers/<name>/` folder, then write `org/<name>` in another repository's policy file
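
For example, a repository's rule could read a shared classifier as in this sketch. The classifier name `low_risk`, the `docs/**` path, and the `pass` result are hypothetical, so use the name and result values that your classifier defines:

```yaml theme={null}
# in a repository's .claude/approvals.yml, under rules
  - purpose: "A docs change takes two people, or one when the shared classifier passes."
    paths: ["docs/**"]  # Assumption: illustrative path
    verdict: { claude: comments, seats: 2 }
    override:
      # Hypothetical classifier in the config repository's .claude/classifiers/low_risk/ folder.
      # Assumption: it reports pass.
      - { if: "org/low_risk = pass", verdict: { claude: approves, seats: 1 } }
```

The organization policy itself can reference the same classifier as `repo/low_risk`.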

Before you delete a shared local or classifier, remove every reference to it. Otherwise, Approvals refuses the policy files that still reference it.

### Change or turn off an organization policy

You can use another config repository for your [organization policy](#organization-policy) or turn the policy off.

> [!NOTE]
>
> Before an [Owner](/docs/en/server-managed-settings#access-control) of your Claude organization can pick another config repository for a github.com organization, they must [connect their GitHub account in the browser](/docs/en/web-quickstart#connect-github). Their GitHub account must be a member of the GitHub organization that the policy applies to. If a different github.com organization owns the new config repository, the account must be a member of both GitHub organizations.

To change the config repository or turn off the organization policy, follow these steps:

1. In your repositories' policy files, remove each `"@name"` and `org/<name>` reference to the current config repository, unless you're moving to one that defines the same name.
2. In each repository that will be left with no rules, [check how GitHub treats stale approvals and stop requiring the **Claude Approvals** check](/docs/en/approvals-setup#turn-off-approvals).
3. With an [Owner role](/docs/en/server-managed-settings#access-control) or the [Claude Ship Admin permission](/docs/en/claude-ship#delegate-claude-ship-administration), go to [**Organization settings > Claude Ship**](https://claude.ai/admin-settings/claude-ship) and click **Edit** on the GitHub organization's row. Turn off **Organization policy**, or have an Owner pick another **Config repository**.
4. In each repository left with no rules, dismiss Claude's approving reviews on open pull requests.

While the **Organization policy** switch is off, a **Claude Approvals** check that's required on the default branch normally ends neutral in a repository that has no policy file. GitHub counts that as passing.

The organization's rules also stop applying if you delete its policy file or remove the Claude GitHub App from the config repository. Complete steps 1 and 2 before you do either, and step 4 afterward.

### Name people on more than one GitHub host

To name people in a policy file shared across GitHub hosts, list each login and team once per host. Prefix the name with `github:` for github.com, or with the hostname for another host, as in `[github:acme/security, acme.ghe.com:corp/security]`. For bots other than `bot:claude` and `bot:github-actions`, put the host first, as in `github:bot:renovate`. On a single host, write names with no prefix.
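
A minimal sketch of a rule shared across two hosts could look like this. The team names and the `acme.ghe.com` hostname are placeholders, and the path is an assumption:

```yaml theme={null}
# in .claude/approvals.yml, under rules
  - purpose: "A change in a .claude folder takes someone from security, on either host."
    paths: ["**/.claude/**"]  # Assumption: illustrative path
    nested: inherit
    verdict:
      claude: comments
      seats:
        # Placeholder teams: one entry for github.com, one for the other host
        - { count: 1, from: [github:acme/security, acme.ghe.com:corp/security] }
```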

## Policy file size and count limits

Keep each file within these limits, or Approvals refuses it:

| What | Limit |
| :- | :- |
| One policy file | 448 KiB |
| Rules in a file | 512 |
| Locals in a file | 512 |
| Patterns in a rule, not counting `"!"` items | 256 |
| Overrides | 16 in a rule, 128 in a file |
| Entries in any list | 1,024 |
| `purpose` | 1,000 characters |
| A condition | 4,096 characters, eight levels of parentheses |
| `seats` as a number, or a set's `count` | 16 |
| Sets in one `seats` | 8 |
| Sets under `resolution` | 16 |
| Teams in one list, or in all the sets of one `seats` | 10 |
| Names under one `use` | 8 |
| Custom classifiers that a file names | 16 |
| Different classifier runs that a file asks for | 32 |

## Pull request size limits

Approvals can evaluate a pull request with thousands of changed files, but a [classifier's](/docs/en/approvals-classifiers) result can then be [`incomplete`](/docs/en/approvals-classifiers#what-a-rule-sees-when-a-classifier-run-gives-no-answer). To get an answer from the classifier, split the pull request.

Under an enforced policy, GitHub lists the **Claude Approvals** check as **Action required** on a pull request with too many changed files or commits:

* **Changed files**: too many for Approvals to list. The check's title reads **Change too large to evaluate**. Split the pull request.
* **Commits**: more than 250, when a set excludes authors with `"!pr/authors"`. The title reads **Too many commits to tell who wrote it**. Have an author squash the pull request to 250 commits or fewer and force-push.

Limit each pull request to 64 policy files totaling at most 1 MiB. Both limits count the policy files in the directories of the changed files and in all of their parent directories, except the root policy file.

Past either limit, the check can show **Action required** with **Too many policy files apply; split the change** or **Policy files too large; split the change**. Split the pull request by directory, or reduce the number or size of those policy files.

## Related resources

* [Set up Claude Approvals](/docs/en/approvals-setup): turn on observe mode, enforce the policy, and require the **Claude Approvals** check
* [Troubleshoot Claude Approvals](/docs/en/approvals-troubleshooting): fix a policy file that the check refuses
* [Claude Approvals classifiers](/docs/en/approvals-classifiers): the classifiers that a condition can read, and how to define your own