# Work with Claude Approvals on a pull request
Source: https://code.claude.com/docs/en/approvals-pull-requests

Find out what a Claude Approvals check title means and what to do next, use the comment commands, and handle pull requests from Claude and from forks

[Claude Approvals](/docs/en/approvals) adds a check named **Claude Approvals** to the pull requests that it evaluates. The check reports who still has to approve the pull request, following a [policy file](/docs/en/approvals-policy) in the repository. On branches that require the check, GitHub can block the merge until it passes.

If your pull request has no check, for example because it's a draft, see [No Claude Approvals check appeared](/docs/en/approvals-troubleshooting#no-claude-approvals-check-appeared).

## Get your pull request through Claude Approvals

Approvals evaluates your pull request after events such as a push or an approval. It reports the result in two places on the pull request:

* **The Claude Approvals check**: in the list of checks at the bottom of the **Conversation** tab. The text beside its name, called its title, gives the approval status, such as **Waiting on human review from any person (1/2)**
* **Claude's comment**: in the conversation, with the reasons for the result. Approvals edits the same comment as the result changes, so it stays where it first appeared

To get to a passing check:

1. **Read the approval status**: the check's title says where your pull request stands, for example who still has to approve
2. **Do what the status calls for**: [find the title](#find-your-approval-status-and-what-to-do-next) to see what that is. For example, ask someone with write access to approve, fix the findings that Code Review posted, or wait for a review to finish
3. **Read the status again**: the title can change at the next evaluation, such as when someone approves or you push. After a push that changes the diff, [earlier approvals can stop counting](/docs/en/approvals-policy#earlier-approvals-after-a-new-push)
4. **Merge**: once the check passes, merge as your repository's GitHub rules allow. Where the policy allows it, Claude can also post an approving review
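
If you'd rather read the status from a script, this minimal sketch picks the check out of a response from GitHub's check runs endpoint, `GET /repos/{owner}/{repo}/commits/{ref}/check-runs`. It assumes that the check's title and summary are the check run's `output.title` and `output.summary`. The `approval_status` helper and the sample response are hypothetical.

```python
CHECK_NAME = "Claude Approvals"


def approval_status(payload):
    """Hypothetical helper: return (title, summary), or None if there's no check."""
    for run in payload["check_runs"]:
        if run["name"] == CHECK_NAME:
            output = run.get("output") or {}
            # Assumption: the text beside the check's name is output.title.
            return output.get("title"), output.get("summary")
    return None  # For example, the pull request is a draft.


# Hypothetical response, trimmed to the fields that the helper reads.
sample = {
    "check_runs": [
        {"name": "build", "output": {"title": None, "summary": None}},
        {
            "name": "Claude Approvals",
            "output": {
                "title": "Waiting on human review from any person (1/2)",
                "summary": "placeholder summary",
            },
        },
    ]
}

print(approval_status(sample)[0])  # Waiting on human review from any person (1/2)
```

Fetch the response again after each push or approval, because the title can change at the next evaluation.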

## Find your approval status and what to do next

The **Claude Approvals** check gives your pull request's approval status in its title, the text beside its name in the list of checks. Find your check's title in these tables to see what it means and what to do next.

For any other title, open the **Claude Approvals** check's summary, which gives the cause and the next step. To find who maintains the policy file, `.claude/approvals.yml`, see who last changed it on the default branch.
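
One way to look that up is with `git log`. This sketch assumes an up-to-date local clone whose default branch is `origin/main`, so change the name if yours differs. Both helper names are hypothetical.

```python
import shlex
import subprocess

POLICY_FILE = ".claude/approvals.yml"


def last_change_command(default_branch="origin/main"):  # Assumed branch name.
    """Hypothetical helper: build the git command for the file's last commit."""
    # -1 keeps only the newest commit; %an and %ae are the author's name and email.
    return ["git", "log", "-1", "--format=%an <%ae>", default_branch, "--", POLICY_FILE]


def last_policy_author(default_branch="origin/main"):
    """Hypothetical helper: run the command in the current clone, return its output."""
    result = subprocess.run(
        last_change_command(default_branch), check=True, capture_output=True, text=True
    )
    return result.stdout.strip()


# Print the command in a form that you can paste into a shell.
print(shlex.join(last_change_command()))
```

Call `last_policy_author()` from the repository's root. The last author is only a lead: they may not be the file's maintainer.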

### Approvals waits for people

With these titles, Approvals is waiting for a person. Outside observe mode, GitHub lists the **Claude Approvals** check among its pending checks, marked **Action required**.

| Title | What to do |
| :- | :- |
| **Waiting on human review from any person (1/2)** | Ask someone with write access to approve. The numbers are the approvals counted so far and the approvals that the policy asks for, and the author usually [counts as one](/docs/en/approvals-policy#whether-a-pull-request’s-author-counts) already. The title can omit "from any person", or name the people or the team that a rule asks for. If the title names people or a team without "any person", the numbers count only their approvals |
| **Claude's approval still stands; dismiss it** | GitHub didn't let Approvals dismiss Claude's review. [Dismiss the review](https://docs.github.com/en/pull-requests/collaborating-with-pull-requests/reviewing-changes-in-pull-requests/dismissing-a-pull-request-review) yourself, or ask someone who can dismiss reviews on the branch |

To see **Claude's approval still stands; dismiss it** less often, ask a repository admin to turn on [**Dismiss stale pull request approvals when new commits are pushed**](/docs/en/approvals-github-rules#required-reviews-and-codeowners). GitHub then dismisses everyone's earlier approvals on most pushes, so reviewers may have to [approve again](/docs/en/approvals-policy#earlier-approvals-after-a-new-push).
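
The numbers in a **Waiting on human review** title tell you how many approvals are missing. This sketch does the subtraction, assuming that the title ends with the counts in the form `(counted/required)`. The helper name is hypothetical.

```python
import re

# Assumption: the counts close the title, as in "(1/2)".
COUNTS = re.compile(r"\((\d+)/(\d+)\)\s*$")


def approvals_still_needed(title):
    """Hypothetical helper: return the missing approvals, or None without counts."""
    match = COUNTS.search(title)
    if match is None:
        return None
    counted, required = map(int, match.groups())
    return max(required - counted, 0)


print(approvals_still_needed("Waiting on human review from any person (1/2)"))  # 1
```

If the title names people or a team without "any person", the missing approvals have to come from them.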

### Approvals waits for Code Review or a classifier

With these titles, Approvals needs an answer from [Code Review](/docs/en/code-review-pull-requests) or a [classifier](/docs/en/approvals-classifiers):

| Title | What to do |
| :- | :- |
| **Waiting for Code Review**, **Waiting for repo/change_risk**, **Waiting for classifiers** | Wait for the result |
| **A classifier had no result**, **A classifier has not run**, or a name in place of "A classifier", as in **repo/change_risk has not run** | [Rerun the Claude Approvals check](#comment-commands-for-approvals). See [what a rule sees without an answer](/docs/en/approvals-classifiers#what-a-rule-sees-when-a-classifier-run-gives-no-answer) |

### A rule or a policy file keeps Approvals from passing

With these titles, a rule holds the pull request or the policy needs a fix:

| Title | What to do |
| :- | :- |
| **Held by Code Review's findings** | Fix the findings that Code Review posted on the pull request, then push. If the policy's [`findings`](/docs/en/approvals-policy#findings) list names you, you can resolve the findings' threads. If the **Claude Approvals** check is still held after you resolve them, push a fix |
| **Held by** followed by a rule's purpose in quotes, **Held by a policy rule** | Ask whoever maintains the policy file what the rule named in the check's summary needs, then push a fix |
| **No rule applies to** followed by a file's name in quotes, **No rule applies to a changed file** | Ask whoever maintains the policy file for a rule with no `if` that covers the file. Rerun the check once that rule merges |
| **This change breaks a policy file**, **Default branch policy file cannot be used** | [Fix the policy file](/docs/en/approvals-troubleshooting#fix-a-policy-file-that-approvals-refuses) |

A failed Code Review from an earlier commit can still hold the check after you push a fix. If no new review starts, post a new comment that contains only [`@claude review`](/docs/en/code-review-pull-requests#comment-commands), which requires write access.

### Approvals passed or nothing ran

With these titles, Approvals passed or didn't evaluate the pull request:

| Title | What to do |
| :- | :- |
| **Passed; no approval from Claude** | If GitHub requires an approval, ask a person |
| **Nothing ran, not blocking: no file is covered** | If someone should review the files that the pull request changes, ask whoever maintains the [policy file](/docs/en/approvals-policy) to cover them |
| **Observe mode ended: not evaluated yet** | Push a commit or [rerun the Claude Approvals check](#comment-commands-for-approvals). If the check passes, a pull request with auto-merge turned on can merge immediately |

If you see **Passed; no approval from Claude**, check for causes such as these:

* A rule says `claude: comments`
* A changed file has no rule, or is a [symlink, submodule pointer, or `.gitattributes` file](/docs/en/approvals-policy#protected-files)
* `claude[bot]` opened the pull request, and the [Claude Approvals GitHub App](#pull-requests-that-claude-opens) isn't both installed and linked
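
The title tables above can be sketched as one ordered lookup, for example for a bot that nudges authors. The patterns assume that titles match the wording in the tables exactly. The `next_step` helper and its short action labels are hypothetical.

```python
import re

# Assumption: titles start with the wording in the tables.
# The first match wins, so the specific "Held by" title comes before the general one.
RULES = [
    (r"Waiting on human review", "ask a reviewer"),
    (r"Claude's approval still stands", "dismiss Claude's review"),
    (r"Waiting for ", "wait"),
    (r"Held by Code Review's findings", "fix the findings"),
    (r"Held by |No rule applies to ", "ask the policy maintainer"),
    (r".+ (had no result|has not run)$", "rerun the check"),
    (r"This change breaks a policy file", "fix the policy file"),
    (r"Default branch policy file cannot be used", "fix the policy file"),
    (r"Passed; no approval from Claude", "ask a person if GitHub requires approval"),
    (r"Nothing ran, not blocking", "ask the policy maintainer if review is needed"),
    (r"Observe mode ended", "push or rerun the check"),
]


def next_step(title):
    """Hypothetical helper: map a check title to a short action label."""
    for pattern, step in RULES:
        if re.match(pattern, title):
            return step
    return "read the check's summary"  # Any other title.


print(next_step("repo/change_risk has not run"))  # rerun the check
```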

## Approvals in observe mode

In observe mode, the **Claude Approvals** check ends neutral, which GitHub counts as passing. Its title starts with **(observe mode)**.

The check can still wait, fail, be withheld, or be missing in cases such as these:

| Case | What the check does |
| :- | :- |
| The pull request changes a policy or classifier file | It can wait for one person, who can be the author. It fails if the change breaks one of those files |
| The default branch's policy file can't be used | It fails until you [fix the policy file](/docs/en/approvals-troubleshooting#fix-a-policy-file-that-approvals-refuses) |
| The title says **Withheld** | Approvals holds back a passing check, for example because another open pull request has the same latest commit. Read the check's summary for what clears it |
| The pull request targets a branch other than the default | No check appears, unless the pull request changes a policy or classifier file |
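
This rough model reads the table as a function that lists each case that applies. The field names are hypothetical. The table lists only some cases, so treat the result as a guess to confirm against the check's summary.

```python
from dataclasses import dataclass


@dataclass
class PullRequest:
    """Hypothetical facts about a pull request in observe mode."""
    targets_default: bool = True
    changes_policy: bool = False  # A policy or classifier file changed.
    breaks_policy: bool = False  # The change breaks one of those files.
    default_policy_usable: bool = True
    shares_latest_commit: bool = False  # One example of a Withheld cause.


def observe_mode_outcome(pr):
    """Hypothetical helper. Returns the outcome of each case that applies."""
    outcomes = []
    if not pr.targets_default and not pr.changes_policy:
        outcomes.append("missing")
    if pr.breaks_policy or not pr.default_policy_usable:
        outcomes.append("fails")
    if pr.changes_policy and not pr.breaks_policy:
        outcomes.append("can wait for one person")
    if pr.shares_latest_commit:
        outcomes.append("withheld")
    return outcomes or ["neutral"]  # GitHub counts neutral as passing.


print(observe_mode_outcome(PullRequest()))  # ['neutral']
print(observe_mode_outcome(PullRequest(targets_default=False)))  # ['missing']
```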

## Comment commands for Approvals

To use a command, post it as a new comment on the pull request. You need write access to the repository. A 😕 reaction on your comment means that the command wasn't carried out in full.

| Command | What it does |
| :- | :- |
| `@claude approvals rerun` | Evaluates the latest commit again. Classifiers can run again, and those runs are billed. Put the command alone on the comment's first line. On a fork's pull request, [read the change first, then add the latest commit's full SHA and post the command as the comment's only text](#pull-requests-from-forks-and-outside-contributors) |
| `@claude approvals rerun <classifier>` | Can [rerun one classifier](#rerun-one-classifier). Each run is billed |
| `@claude approve` | Can count as your approval of the latest commit for the **Claude Approvals** check. To name a commit, add its full SHA, which a pull request from a fork requires. Make the command the comment's only text |
| `@claude approvals resolve <ids>` | Can close the findings with those IDs, if the policy's [`findings`](/docs/en/approvals-policy#findings) list names you. Put the command alone on the comment's first line, with one to eight finding IDs such as `f-1a2b3c4d` |
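
To catch format mistakes before you post, you could build the comment text in a script. This sketch assumes that a full SHA has 40 hexadecimal characters, and it resolves one finding ID per comment. Both helper names are hypothetical.

```python
import re

FULL_SHA = re.compile(r"[0-9a-f]{40}")  # Assumption: SHA-1 commit IDs.


def approve_comment(sha=None, from_fork=False):
    """Hypothetical helper: build the whole text of an approve comment."""
    if sha is None:
        if from_fork:
            raise ValueError("a pull request from a fork requires the full SHA")
        return "@claude approve"
    if not FULL_SHA.fullmatch(sha):
        raise ValueError("use the full SHA, not a short one")
    return f"@claude approve {sha}"


def resolve_comment(finding_id):
    """Hypothetical helper: build the first line of a resolve comment."""
    return f"@claude approvals resolve {finding_id}"


print(resolve_comment("f-1a2b3c4d"))  # @claude approvals resolve f-1a2b3c4d
```

You can post the result as a new comment in the GitHub UI or with the GitHub CLI's `gh pr comment <number> --body <text>`.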

Approvals can also act on `@claude approvals rerun` from a GitHub App's bot account. That comment starts an evaluation in which classifiers can run and are billed, but it doesn't vouch for a [fork's commit](#pull-requests-from-forks-and-outside-contributors).

Comment `@claude approve` on your own pull request when the check's summary says that you [don't count as an approval](/docs/en/approvals-policy#whether-a-pull-request’s-author-counts). To withdraw that approval, edit or delete each of your `@claude approve` comments. Approvals doesn't count an edited comment as an approval, so to approve again, post a new comment.
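
This sketch shows why you have to edit or delete each comment: one unedited `@claude approve` comment is enough to keep the approval. It's a simplified model that ignores which commit a comment covers and assumes 40-character SHAs. The `Comment` type, the helper, and the username are hypothetical.

```python
import re
from dataclasses import dataclass

# The command is the comment's only text. Assumption: a full SHA has 40 hex characters.
APPROVE = re.compile(r"@claude approve( [0-9a-f]{40})?")


@dataclass
class Comment:
    """Hypothetical record. A deleted comment is simply absent from the list."""
    author: str
    body: str
    edited: bool = False


def has_comment_approval(comments, user):
    """Hypothetical helper: True while an unedited approve comment from user remains."""
    return any(
        c.author == user and not c.edited and APPROVE.fullmatch(c.body.strip())
        for c in comments
    )


comments = [Comment("dev", "@claude approve"), Comment("dev", "@claude approve")]
comments[0].edited = True
print(has_comment_approval(comments, "dev"))  # True: the second comment remains
comments[1].edited = True
print(has_comment_approval(comments, "dev"))  # False: both comments were edited
```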

### Rerun one classifier

You can rerun [Code Review](/docs/en/code-review) or a [custom classifier](/docs/en/approvals-classifiers) that your policy uses. Comment `@claude approvals rerun <classifier>` on a non-draft pull request outside [observe mode](#approvals-in-observe-mode). On a fork's pull request, [vouch for the latest commit first](#pull-requests-from-forks-and-outside-contributors). Put the command alone on the comment's first line, as in these examples:

* **Code Review**: `@claude approvals rerun claude/code_review`
* **A custom classifier**: `@claude approvals rerun repo/change_risk`
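
Those conditions can be checked before you post. In this sketch, `rerun_comment` and its parameters are hypothetical.

```python
def rerun_comment(classifier, *, draft=False, observe_mode=False,
                  from_fork=False, vouched=False):
    """Hypothetical helper: build a comment that reruns one classifier."""
    if draft or observe_mode:
        raise ValueError("needs a non-draft pull request outside observe mode")
    if from_fork and not vouched:
        raise ValueError("vouch for the fork's latest commit first")
    return f"@claude approvals rerun {classifier}"


print(rerun_comment("claude/code_review"))  # @claude approvals rerun claude/code_review
```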

One comment can start more than one run, such as when `.claude/classifiers/` folders in several subdirectories each define the classifier that you name. Each run is billed. The classifier's earlier answer can count until the new one arrives, so a pull request with a passing **Claude Approvals** check can merge before the rerun finishes.

After [three answers on the same diff](/docs/en/approvals-classifiers#when-a-classifier-runs), a custom classifier normally repeats its last answer when you rerun it. To let it run again, push a commit that changes the diff.
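
This toy model illustrates that limit. It isn't how Approvals is implemented. The class, the diff IDs, and the stand-in classifier are hypothetical, and it assumes that every run gives an answer.

```python
import itertools
from collections import defaultdict

ANSWERS_PER_DIFF = 3


class ClassifierModel:
    """Hypothetical model of a custom classifier's reruns."""

    def __init__(self, run):
        self.run = run
        self.answers = defaultdict(list)  # Answers so far, per diff.

    def rerun(self, diff_id):
        history = self.answers[diff_id]
        if len(history) < ANSWERS_PER_DIFF:
            # Assumption: every run gives an answer.
            history.append(self.run(diff_id))
        return history[-1]  # At the limit, this repeats the last answer.


runs = itertools.count(1)
model = ClassifierModel(lambda diff_id: f"answer {next(runs)}")

same_diff = [model.rerun("diff-a") for _ in range(4)]
new_diff = model.rerun("diff-b")  # A push that changes the diff.
print(same_diff)  # ['answer 1', 'answer 2', 'answer 3', 'answer 3']
print(new_diff)  # answer 4
```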

## Pull requests from Claude, forks, and outside contributors

Before Claude can approve a pull request that `claude[bot]` opened, you need a second GitHub App. A pull request from a fork, or from a person without write access, can need action from a maintainer.

### Pull requests that Claude opens

Until you add a second GitHub App, the **Claude Approvals** check on a pull request that `claude[bot]` opened can pass with the title **Passed; no approval from Claude**.

To get Claude's approval on those pull requests, add a second app:

1. **Install it**: ask an owner of your GitHub organization to install the [Claude Approvals GitHub App](https://github.com/apps/claude-approvals/installations/new) on the repository.
2. **Link it**: ask an Owner or [Claude Ship admin](/docs/en/claude-ship#delegate-claude-ship-administration) who also owns the GitHub organization to [link the app to your Claude organization](https://claude.ai/settings/claude-approvals/github/finish). If they can't link it, contact [Anthropic support](https://support.claude.com).

Then [rerun the check](#comment-commands-for-approvals) on an open pull request that `claude[bot]` opened. Leave the required check's source as it is, because the [Claude GitHub App](https://github.com/apps/claude) still reports the check.

### Pull requests from forks and outside contributors

On a fork's pull request, Approvals can wait for a maintainer, meaning someone with write access:

* **Until a maintainer vouches for a commit**: no classifier's answer counts, including Code Review's. For rules that use a classifier, the **Claude Approvals** check's title can read **No classifier result counts on this commit**.
* **To vouch for a commit**: outside observe mode, if you have write access, read the change. Then comment `@claude approvals rerun` followed by the latest commit's full SHA, as the comment's only text. Classifiers can then run for that commit. If you omit the SHA, the command can cover the commit that was latest when you commented.
* **A pass waits for a maintainer**: this applies outside observe mode when a rule covers a changed file. On a fork's pull request, or one opened by a person without write access, the check can pass only after a maintainer other than the opener approves. That approval is separate from vouching.
* **A rule with `"!pr/authors"`**: a maintainer who isn't a [known author](/docs/en/approvals-policy#whether-a-pull-request’s-author-counts) can approve to fill a seat that excludes authors. If the check's title reads **Cannot tell who wrote this change**, follow the steps in the check's summary.
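
Vouching and approving are two separate steps, which this sketch keeps as two functions. The helper names, parameters, and usernames are hypothetical, and it assumes 40-character SHAs. It models only the wait for a maintainer, so the policy's rules can still hold the check.

```python
import re


def vouch_comment(sha):
    """Hypothetical helper: build the whole text of a vouching comment."""
    if not re.fullmatch(r"[0-9a-f]{40}", sha):  # Assumption: SHA-1 commit IDs.
        raise ValueError("use the latest commit's full SHA")
    return f"@claude approvals rerun {sha}"


def maintainer_wait_is_over(*, opener, approvers, maintainers, from_fork,
                            rule_covers_change=True, observe_mode=False):
    """Hypothetical helper: False while a pass still waits for a maintainer."""
    outside = from_fork or opener not in maintainers
    if observe_mode or not rule_covers_change or not outside:
        return True  # The wait doesn't apply.
    # The opener's own approval doesn't end the wait.
    return any(a in maintainers and a != opener for a in approvers)


team = {"maya", "sam"}  # Hypothetical people with write access.
print(maintainer_wait_is_over(
    opener="maya", approvers={"maya"}, maintainers=team, from_fork=True))  # False
print(maintainer_wait_is_over(
    opener="maya", approvers={"sam"}, maintainers=team, from_fork=True))  # True
```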

## Related resources

* [Claude Approvals](/docs/en/approvals): what a policy is and what it affects
* [Troubleshoot Claude Approvals](/docs/en/approvals-troubleshooting): when no check appears, or the check doesn't pass
* [Claude Approvals policy file reference](/docs/en/approvals-policy): the keys that a check's summary names