# Set up Claude Approvals
Source: https://code.claude.com/docs/en/approvals-setup

Turn on Claude Approvals in a GitHub repository: start in observe mode, enforce the policy, require the check, limit what it spends, and turn it off.

[Claude Approvals](/docs/en/approvals) is a check on GitHub pull requests that reports who still has to approve. To turn it on in a repository, commit a [policy file](/docs/en/approvals-policy) at `.claude/approvals.yml` in the repository's root, on its default branch. Once the file is on the default branch, Approvals can start [billing](#what-approvals-costs).

## Prerequisites

To set up and enforce Approvals, you need:

* A Claude organization that [qualifies](/docs/en/approvals#availability), with [usage credits](https://support.claude.com/en/articles/12429409-extra-usage-for-paid-claude-plans) to pay for the model runs that a policy starts
* The [Claude GitHub App](https://github.com/apps/claude), installed on the repository and [linked to your Claude organization](/docs/en/admin-setup#connected-github-accounts)
* Permission to merge into the default branch
* Admin access to the repository on GitHub, to require the **Claude Approvals** check. A private repository also needs a [paid GitHub plan](https://docs.github.com/en/get-started/learning-about-github/githubs-plans)
* Two people with write access, before you enforce either policy on this page. Both policies require two people on a change under `.claude/`, which includes the policy file

## Plan your first policy

In a [policy file](/docs/en/approvals-policy), you set who has to approve a pull request. For your first one, decide whether Claude can approve, then copy the starter policy that matches:

* **[Let Claude approve when Code Review passes](#let-claude-approve-when-code-review-passes)**: a pull request that passes Claude's review usually needs only its author
* **[Keep two people on each change](#keep-two-people-on-each-change)**: a pull request usually needs one person besides the author, and Claude only comments

Both policies start in observe mode, where the **Claude Approvals** check shows what the policy would decide and [normally counts as passing](/docs/en/approvals-pull-requests#approvals-in-observe-mode).

Both also name `claude/code_review`. Keep it in a rule that matches the files you want reviewed, so that [automatic Code Reviews continue](/docs/en/approvals#keep-automatic-code-reviews) in observe mode and once you enforce.
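
If you later narrow a starter policy, a rule that keeps automatic reviews might look like this minimal sketch. It reuses only keys from the starter policies on this page, and `src/**` is a hypothetical path that stands in for the files you want reviewed:

```yaml theme={null}
# Fragment of the rules list in .claude/approvals.yml
rules:
  - purpose: "Application code takes two people and keeps Code Review."
    paths: ["src/**"]               # hypothetical path: match the files you want reviewed
    verdict: { claude: comments, seats: 2 }
    advisory: [claude/code_review]  # keeps claude/code_review named for these files
```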

> [!TIP]
>
> To have Claude write or change a policy file for you, type [`/claude-approvals`](/docs/en/commands) at the Claude Code prompt in your repository, followed by what you want. The command requires Claude Code v2.1.331 or later and [feature-flag fetching](/docs/en/env-vars#features-that-need-feature-flag-fetching).

### Let Claude approve when Code Review passes

Once you enforce this starter policy, a pull request that passes Claude's review usually needs only its author, except for changes under `.claude/`. Other pull requests usually need one person [besides the author](/docs/en/approvals-policy#whether-a-pull-request’s-author-counts).

In this policy, the first rule asks for two people on a change. Its `override` lowers that to one and lets Claude approve when `claude/code_review` reads `pass`. The second rule asks for two people on a change under `.claude/`:

```yaml theme={null}
# .claude/approvals.yml
version: 1
mode: observe
rules:
  - purpose: "A change takes two people. When Claude's review passes, one is enough and Claude approves."
    paths: ["**"]
    verdict: { claude: comments, seats: 2 }
    override:
      - { if: "claude/code_review = pass", verdict: { claude: approves, seats: 1 } }
  - purpose: "A change in a .claude folder takes two people."
    paths: ["**/.claude/**"]
    nested: inherit
    verdict: { claude: comments, seats: 2 }
```

This policy can start a billed Code Review at each push, including in observe mode. If your [Code Review settings](/docs/en/code-review-setup#set-when-reviews-run) ask for fewer reviews, the policy's reviews run in addition to them.

### Keep two people on each change

Use this starter policy to ask for two people on each change. The author usually counts as one of the two, so once you enforce the policy, a pull request usually needs one person besides the author, and Claude only comments.

In this policy, the first rule lists `claude/code_review` under [`advisory`](/docs/en/approvals-policy#advisory), so pull requests can get a [billed Code Review](#what-approvals-costs):

```yaml theme={null}
# .claude/approvals.yml
version: 1
mode: observe
rules:
  - purpose: "A change takes two people."
    paths: ["**"]
    verdict: { claude: comments, seats: 2 }
    advisory: [claude/code_review]
  - purpose: "A change in a .claude folder takes two people."
    paths: ["**/.claude/**"]
    nested: inherit
    verdict: { claude: comments, seats: 2 }
```

## Turn on Approvals in observe mode

Add your policy file in a pull request of its own, then open a second pull request to see the **Claude Approvals** check:

**1. Add the policy file**

From a branch in the repository, open a pull request that only adds the policy at `.claude/approvals.yml` in the repository's root.

**2. Merge the pull request**

Merge when Claude comments that it "found the policy file in this change valid". If the file is invalid, a failed check titled **This change breaks a policy file** appears. [Fix it](/docs/en/approvals-troubleshooting#fix-a-policy-file-that-approvals-refuses) in this pull request.

**3. Open another pull request**

Open a non-draft pull request into the default branch. A **Claude Approvals** check appears with a title that starts with **(observe mode)**.

If nothing appears, see [No Claude Approvals check appeared](/docs/en/approvals-troubleshooting#no-claude-approvals-check-appeared).

## Enforce your policy and require Claude Approvals

Enforce the policy once the **Claude Approvals** check titles that you see in observe mode match what your reviewers decide. From then on, the check can block a merge, and [Claude can approve](/docs/en/approvals-github-rules#merges-without-human-review) where the policy allows it.

### Decide which files and branches to protect

Before you [switch your policy from observe mode to enforcement](#switch-from-observe-mode-to-enforcement), decide which files need a person, which branches the check gates, and when to change GitHub's required approvals:

* **Files**: decide which ones need a person's approval whatever Claude finds, then copy [this rule](/docs/en/approvals-github-rules#ask-for-a-person-who-isn’t-an-author) and narrow its `paths` list
* **Branches**: an enforced policy also covers pull requests into branches other than the default branch, so list each branch whose merges the **Claude Approvals** check should gate. On those branches, a pull request with no covered file gets no check, so if the check is required, GitHub keeps waiting for it and holds the merge
* **GitHub's required approvals**: [change the number of approvals that GitHub requires](/docs/en/approvals-github-rules#required-reviews-and-codeowners) only after the last step of the switch
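
For the **Files** decision, narrowing the copied rule might look like this minimal sketch. It shows only the `paths` key, and both patterns are hypothetical. Keep the rule's other keys as you copied them:

```yaml theme={null}
# The paths key of the copied rule; its other keys stay unchanged
paths:
  - "deploy/**"         # hypothetical: deployment configuration
  - "**/migrations/**"  # hypothetical: database migrations in any folder
```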

### Switch from observe mode to enforcement

A policy file's [`mode`](/docs/en/approvals-policy#top-level-keys) key is one of these:

* **`observe`**: the **Claude Approvals** check shows what the policy would decide, Claude doesn't approve, and the check [normally counts as passing](/docs/en/approvals-pull-requests#approvals-in-observe-mode)
* **`enforce`**: the check can block a merge, and Claude can approve where the policy allows it. This is the default, so a policy file with no `mode` line is enforced

To enforce your policy, follow these steps. After the first step, an open pull request can keep a check that GitHub counts as passing until you rerun Approvals on it. Keep open pull requests out of the merge queue until you have rerun Approvals on them in step 2.

**1. Delete the mode: observe line**

Delete the `mode: observe` line from your policy file and merge that change into the default branch.
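
As a sketch, assuming you started from [Let Claude approve when Code Review passes](#let-claude-approve-when-code-review-passes) and changed nothing else, the file would then look like this:

```yaml theme={null}
# .claude/approvals.yml
version: 1
# No mode line: enforce is the default
rules:
  - purpose: "A change takes two people. When Claude's review passes, one is enough and Claude approves."
    paths: ["**"]
    verdict: { claude: comments, seats: 2 }
    override:
      - { if: "claude/code_review = pass", verdict: { claude: approves, seats: 1 } }
  - purpose: "A change in a .claude folder takes two people."
    paths: ["**/.claude/**"]
    nested: inherit
    verdict: { claude: comments, seats: 2 }
```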

**2. Rerun Approvals on open pull requests**

Five minutes after the merge, comment `@claude approvals rerun` on each open pull request whose check title starts with **(observe mode)** or **Observe mode ended**. On a pull request from a fork, [read the change first and add the latest commit's full SHA](/docs/en/approvals-pull-requests#pull-requests-from-forks-and-outside-contributors).

**3. Require Claude Approvals in GitHub**

Require the check only in a repository whose default branch has a [root policy file](/docs/en/approvals-policy#where-to-put-a-policy-file), or in a repository that a rule in your [organization policy](/docs/en/approvals-policy#organization-policy) matches. In other repositories, a required check can block merges.

For the default branch and each branch you listed, [require status checks to pass](https://docs.github.com/en/repositories/configuring-branches-and-merges-in-your-repository/managing-protected-branches/about-protected-branches#require-status-checks-before-merging) and add **Claude Approvals**. As its source, select the Claude app that reported it.

**4. Confirm that Approvals blocks a merge**

Open a pull request that changes a file under `.claude/`. When the check finishes, the title reads **Waiting on human review from any person (1/2)**, and GitHub's merge box lists the check as required.

Approvals later evaluates some of the pull requests that you didn't rerun, which can start [billed runs](#what-approvals-costs).

### Set the source that GitHub accepts for Claude Approvals

Set the required check's source to the Claude app. If you allow **any source**, GitHub also accepts a check named **Claude Approvals** that something other than the Claude app reports. To set the source through GitHub's API, put the Claude app's ID, `1236702`, in `integration_id` for a ruleset or in `app_id` for a branch protection rule.
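
This minimal sketch shows where the ID might go in each request body. It's written as YAML for readability, while the API takes JSON. Apart from `integration_id`, `app_id`, and the ID, the field names are assumptions based on GitHub's REST API, so check them against GitHub's reference:

```yaml theme={null}
# Ruleset: one entry in the rules array (surrounding field names assumed from GitHub's REST API)
type: required_status_checks
parameters:
  strict_required_status_checks_policy: false  # assumed: keep your current setting
  required_status_checks:
    - context: Claude Approvals
      integration_id: 1236702                  # accept the check only from the Claude app
---
# Branch protection rule: the required_status_checks object (same assumption)
required_status_checks:
  strict: false                                # assumed: keep your current setting
  checks:
    - context: Claude Approvals
      app_id: 1236702                          # accept the check only from the Claude app
```

Both fragments list only this check. Include any other checks that you already require in the same list.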

## Control what Approvals spends

Approvals bills your organization's usage credits for the model runs that a policy starts, including in observe mode. Billing can start, and it [continues, even while usage credits are turned off](/docs/en/claude-ship#how-each-claude-ship-agent-is-billed). To keep any policy file from starting billing, an Owner or [Claude Ship admin](/docs/en/claude-ship#delegate-claude-ship-administration) can [turn off Approvals](#turn-off-approvals) for the whole organization.

You can stop the billed runs that a policy starts in the following ways:

* **Remove the classifiers**: take `claude/code_review` and any other [classifiers](/docs/en/approvals-classifiers) out of your policy files. That can change who has to approve, and normally also [stops automatic Code Reviews](/docs/en/approvals#keep-automatic-code-reviews).
* **Delete the policy files or turn off Approvals**: follow the order in [Turn off Approvals](#turn-off-approvals), for a repository or your organization. Code Review then runs by [its own settings](/docs/en/code-review-setup#set-when-reviews-run), and those reviews are billed.
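
As a sketch of removing the classifiers, assuming you started from either policy on this page, the first rule would lose its `override` or `advisory` key:

```yaml theme={null}
# First rule of .claude/approvals.yml; the .claude folder rule is unchanged and not shown
rules:
  - purpose: "A change takes two people."
    paths: ["**"]
    verdict: { claude: comments, seats: 2 }
    # No override or advisory key, so this rule names no classifier
```

If the rule had the `override`, Claude no longer approves under it, and a change keeps its two seats.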

### What Approvals costs

If you name `claude/code_review` in an `if` condition or under [`advisory`](/docs/en/approvals-policy#advisory), you can be [billed for a Code Review](/docs/en/code-review-costs) when a pull request opens and at each push.

A rule can also read other [classifiers](/docs/en/approvals-classifiers). For `claude/diff` and custom classifiers, each [run that calls a model](/docs/en/approvals-classifiers#what-a-classifier-run-costs) is billed. To limit each run of a custom classifier, set its [`budget`](/docs/en/approvals-classifiers#budget) key.

### Limit what a policy costs

To cap what your organization pays for the Code Reviews and classifier runs that a policy starts, set a spend limit. With an Owner role, you can set any of these limits at [**Organization settings > Usage**](https://claude.ai/admin-settings/usage):

* **Your organization's spend limit for usage credits**: covers Approvals
* **Code Review's spend limit**: covers a policy's reviews together with Code Review's other reviews. Under **Services**, open the **Claude Code Review** row's menu and select **Edit spend limit**
* **Classifier runs' spend limit**: under **Services**, open the Approvals row's menu and select **Edit spend limit**. The row has no limit when it first appears

On that page, the **Claude Code Review** row under **Services** can start without a limit:

* **The row shows a dash where the limit goes**: a monthly limit is set for you when a policy's first billed review starts. Change it once the amount shows
* **Code Review was turned on before your policy**: the row has no limit until you set one

If a reseller bills your organization, ask your reseller for a limit.

When Code Review reaches its limit [for your organization](/docs/en/code-review-costs#limit-your-spend) or [for a repository](/docs/en/code-review-costs#set-a-monthly-spend-limit-for-a-repository), a check that needs Claude's review can stop passing. Raise the limit or wait for it to reset.

## Turn off Approvals

You can turn off Approvals for one repository, for a GitHub organization, or for your whole Claude organization.

> [!WARNING]
>
> Suspend or uninstall the Claude GitHub App, or unlink your GitHub organization, only after you turn off Approvals. If you take any of those steps first, a required **Claude Approvals** check can block merges. GitHub can also continue to count Claude's approving reviews that are left on open pull requests.

Follow this order:

1. **Check how GitHub treats stale approvals**: where GitHub requires approvals, turn on [**Dismiss stale pull request approvals when new commits are pushed**](/docs/en/approvals-github-rules#required-reviews-and-codeowners). Otherwise, GitHub can continue to count Claude's approving review after a new push, until you dismiss the review in the last step.
2. **Stop requiring the check**: in GitHub, remove **Claude Approvals** from the required checks of each branch protection rule and ruleset.
3. **Turn Approvals off**: [choose how](#ways-to-turn-off-approvals), by the scope that you want.
4. **Dismiss Claude's reviews**: on open pull requests that Claude approved, dismiss that review in GitHub.

To keep Approvals on and stop the check from blocking, first stop requiring it on branches other than the default branch. Then put `mode: observe` in every policy file in the repository. If you have an [organization policy](/docs/en/approvals-policy#organization-policy), exclude the repository from it: in the policy's config repository, add `"!org:<repository>/**"` to the `paths` of every organization rule. The check then [normally stops blocking](/docs/en/approvals-pull-requests#approvals-in-observe-mode), and classifiers still run and bill.
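
The exclusion might look like this minimal sketch. It assumes that an organization rule uses the same keys as a repository rule. The `purpose`, the `verdict`, and `<existing pattern>` are hypothetical stand-ins for what your rule already has:

```yaml theme={null}
# One rule of the organization policy, in its config repository
# Assumption: same keys as a repository rule; purpose and verdict are hypothetical
rules:
  - purpose: "A change takes two people."
    paths:
      - "<existing pattern>"    # placeholder: keep the rule's current entries
      - "!org:<repository>/**"  # excludes the repository from this rule
    verdict: { claude: comments, seats: 2 }
```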

### Ways to turn off Approvals

The following table shows how to turn off Approvals for a repository or an organization:

| Scope | How to turn off Approvals |
| :- | :- |
| One repository, without an Owner or Claude Ship admin | Delete every policy file from the default branch. If you have an [organization policy](/docs/en/approvals-policy#organization-policy), also add `"!org:<repository>/**"` to the `paths` of each of its rules, in its config repository |
| A GitHub organization, or a repository whose **Edit** dialog shows **Claude Approvals** | With an [Owner role](/docs/en/server-managed-settings#access-control) or the [Claude Ship Admin permission](/docs/en/claude-ship#delegate-claude-ship-administration), go to [**Organization settings > Claude Ship**](https://claude.ai/admin-settings/claude-ship), click **Edit** on its row, and turn off **Claude Approvals** |
| The whole Claude organization | With an Owner role or the Claude Ship Admin permission, go to [**Organization settings > Claude Ship**](https://claude.ai/admin-settings/claude-ship) and click **Block globally** in the **Approve** row. To turn it back on, click **Allow policy files** in the same row |

After you turn off Approvals for the whole Claude organization, it stays off even if a policy file is merged later. If you're turning off Code Review too, turn off Approvals first, because a policy can start billed reviews where Code Review is off.

## Related resources

* [Claude Approvals policy file reference](/docs/en/approvals-policy): keys and an example policy
* [Approvals and your GitHub rules](/docs/en/approvals-github-rules): what can merge without a person, and who can change the policy
* [Troubleshoot Claude Approvals](/docs/en/approvals-troubleshooting): when no check appears, or the check refuses a policy file