# Troubleshoot Claude Approvals
Source: https://code.claude.com/docs/en/approvals-troubleshooting

Fix a Claude Approvals check that didn't appear or doesn't pass, a policy file that Approvals refuses, and a classifier that gives no answer

[Claude Approvals](/docs/en/approvals) is a check on GitHub pull requests that reports who still has to approve. Start here when the check didn't appear or doesn't pass, when Approvals refuses a policy file, or when a classifier gives no answer.

If the **Claude Approvals** check on your pull request has a title that isn't covered here, see [Find your approval status and what to do next](/docs/en/approvals-pull-requests#find-your-approval-status-and-what-to-do-next).

## No Claude Approvals check appeared

When [Claude Approvals](/docs/en/approvals) can't run, it sometimes posts nothing at all: no check and no comment.

### Check your pull request and policy file

Start with the causes that you can check yourself:

| Cause | What to do |
| :- | :- |
| The pull request is a draft | Mark it ready for review |
| The [policy file](/docs/en/approvals-policy#where-to-put-a-policy-file) isn't where Approvals looks | Put it at `.claude/approvals.yml` in the repository's root, on the default branch, with `version: 1` |
| Nothing has happened on the pull request since the policy file merged | Push a commit to the pull request |
| The policy is in observe mode, and the pull request targets a branch other than the default branch | Expect no check, unless the pull request changes a policy or classifier file |
| The policy is enforced, and no rule covers any file that the pull request changes | See [what happens when no rule covers a file](/docs/en/approvals-policy#how-rules-combine-into-one-verdict) |
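
To rule out the policy file's location, you can read the copy on the default branch instead of the one in your working tree. This is a minimal sketch, assuming `git` is installed and you pass the default branch's ref yourself. It only looks for an unindented `version: 1` line, so it doesn't tell you whether Approvals accepts the rest of the file. The helper names are hypothetical.

```python
import re
import subprocess
import sys
from typing import Optional

POLICY_PATH = ".claude/approvals.yml"


def declares_version_1(text: str) -> bool:
    """Hypothetical helper: True if an unindented `version: 1` line exists."""
    pattern = r"^version:[ \t]+1([ \t]+#.*)?[ \t]*$"
    return re.search(pattern, text, re.MULTILINE) is not None


def read_policy(ref: str) -> Optional[str]:
    """Hypothetical helper: return the policy file at `ref`, or None if git can't show it."""
    result = subprocess.run(
        ["git", "show", f"{ref}:{POLICY_PATH}"],
        capture_output=True,
        text=True,
    )
    return result.stdout if result.returncode == 0 else None


if __name__ == "__main__" and len(sys.argv) == 2:
    # Assumption: the argument is the default branch's ref, such as origin/main.
    policy = read_policy(sys.argv[1])
    if policy is None:
        print(f"Can't read {POLICY_PATH} at {sys.argv[1]}")
    elif not declares_version_1(policy):
        print("Found the file, but no top-level `version: 1` line")
    else:
        print("Found the file with `version: 1`")
```

Run `git fetch origin` first, then run the script with the ref as its argument, such as `origin/main` if `main` is your default branch.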

### Claude left a comment and no Approvals check

The following table gives the next step for comments Claude posts on your pull request when the **Claude Approvals** check is missing:

| Comment says | What to do |
| :- | :- |
| Approvals "did not run on this change" | Do what the comment says. One cause is a pull request that moves a file into or out of the paths that the policy's rules cover. Make that move in two pull requests, one that adds the file under its new name and one that removes the old one |
| "More than one Claude organization is connected to this GitHub account" | Ask an Owner or [Claude Ship admin](/docs/en/claude-ship#delegate-claude-ship-administration) of the Claude organization that should run Approvals to click **Connect** next to the repository's GitHub organization on [**Organization settings > Claude Ship**](https://claude.ai/admin-settings/claude-ship). Then push a commit |
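
To find the moves that you might need to split, you can list the renames that have one side inside the covered paths and one side outside. This sketch assumes that you can describe the covered paths as directory prefixes. The prefix `services/billing/`, the file names, and the helper name are hypothetical.

```python
def crossing_renames(name_status: str, covered: tuple) -> list:
    """Hypothetical helper: return (old, new) renames that cross the covered paths.

    `name_status` is the output of `git diff --name-status -M <base>...HEAD`.
    """
    crossing = []
    for line in name_status.splitlines():
        fields = line.split("\t")
        # Rename lines look like: R<similarity> <TAB> old path <TAB> new path
        if len(fields) == 3 and fields[0].startswith("R"):
            old, new = fields[1], fields[2]
            # Keep the rename only if exactly one side is covered.
            if old.startswith(covered) != new.startswith(covered):
                crossing.append((old, new))
    return crossing


# Assumption: hypothetical prefix and diff output, for illustration only.
COVERED = ("services/billing/",)
SAMPLE = (
    "M\tREADME.md\n"
    "R100\ttools/tax.py\tservices/billing/tax.py\n"
    "R095\tservices/billing/a.py\tservices/billing/b.py\n"
)

for old_path, new_path in crossing_renames(SAMPLE, COVERED):
    print(f"Split this move: add {new_path}, then remove {old_path}")
```

In the sample, only the move of `tax.py` is reported, because the other rename stays inside the covered prefix.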

### Ask an Owner or Claude Ship admin to check your Claude organization

Ask an Owner or Claude Ship admin to check each of these for your Claude organization:

| What to check | Where |
| :- | :- |
| Whether the organization qualifies | [Availability](/docs/en/approvals#availability) |
| Whether the [Claude GitHub App](https://github.com/apps/claude) can access the repository and is linked | [**Organization settings > Git providers**](https://claude.ai/admin-settings/source-control) |
| Whether Approvals is turned off | The **Approvals** column and the **Approve** row on [**Organization settings > Claude Ship**](https://claude.ai/admin-settings/claude-ship) |

### Check for a GitHub IP allow list

GitHub refuses Approvals' requests from an address that isn't on an organization's IP allow list, which can leave the pull request with no check or comment.

Ask an owner of the repository's GitHub organization or enterprise whether it restricts access by IP address. If it does, ask the owner to allow all of Anthropic's outbound addresses, as [GitHub allow lists and firewalls](/docs/en/network-config#github-allow-lists-and-firewalls) describes. Once the addresses are allowed, push a commit to your pull request.
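
Because every outbound address has to be allowed, it can help to compare the two lists as ranges instead of by eye. This is a minimal sketch, assuming the owner copies both lists by hand. The ranges in it are reserved documentation ranges that stand in for real values, not Anthropic's addresses, and the helper name is hypothetical.

```python
from ipaddress import collapse_addresses, ip_network


def uncovered(required: list, allowed: list) -> list:
    """Hypothetical helper: return the required ranges that the allow list doesn't fully contain."""
    allowed_nets = [ip_network(cidr) for cidr in allowed]
    missing = []
    for cidr in required:
        net = ip_network(cidr)
        # Merge adjacent entries of the same IP version, so two halves count as a whole.
        merged = collapse_addresses(a for a in allowed_nets if a.version == net.version)
        if not any(net.subnet_of(a) for a in merged):
            missing.append(cidr)
    return missing


# Assumption: placeholder ranges. Replace them with the published outbound
# addresses and the entries on the organization's allow list.
REQUIRED = ["192.0.2.0/24", "198.51.100.0/24"]
ALLOWED = ["192.0.2.0/25", "192.0.2.128/25"]

print(uncovered(REQUIRED, ALLOWED))  # ['198.51.100.0/24']
```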

## Approvals doesn't pass after you resolve a review thread

If the **Claude Approvals** check doesn't pass after you resolve a review thread, check whether your policy's [`findings`](/docs/en/approvals-policy#findings) list names you. If it doesn't, close the finding by pushing a fix or by asking someone on the list to resolve the thread.

To add or change the list, edit the [`findings` key](/docs/en/approvals-policy#findings) and merge the change. Five minutes after the merge, reopen the thread if it's still resolved, and have someone on the list resolve it. If the check still doesn't pass, push a fix.

## Approvals passed and GitHub still blocks merging

Read the rule that GitHub's merge box names. If it asks for a review, GitHub's branch rules require one that the policy doesn't, so have someone other than the author approve in a GitHub review. For what GitHub counts, see [Required reviews and CODEOWNERS](/docs/en/approvals-github-rules#required-reviews-and-codeowners).

## Fix a policy file that Approvals refuses

If the **Claude Approvals** check's summary names your organization's policy file, fix that file in the [config repository](/docs/en/approvals-policy#organization-policy).

This table lists **Claude Approvals** check titles for a refused policy file, and which copy to fix:

| Title | Copy at fault | Messages | What to do |
| :- | :- | :- | :- |
| **This change breaks a policy file** | The pull request's own | **Policy files in this change**, in the check's summary | Fix it in this pull request |
| **Default branch policy file cannot be used**, **Default branch policy file must be version 1**, **Default branch policy file is too large** | The root policy file on the default branch | The check's summary | Fix it in a new pull request from a branch of this repository. **Policy files in this change** on that pull request shows whether the new copy loads. Its check still fails, as every pull request's check does until the fix merges, whether the policy is in observe mode or enforced. Where the branch requires the check, ask someone who can bypass the branch rules to merge the fix |
| **A policy file cannot be used** | A directory's policy file on the default branch | The check's summary | Fix it as you would the root policy file |

After the fix merges, wait five minutes, then comment [`@claude approvals rerun`](/docs/en/approvals-pull-requests#comment-commands-for-approvals) on each open pull request whose check hasn't updated. On a pull request from a fork, [read the change first and add the latest commit's full SHA](/docs/en/approvals-pull-requests#pull-requests-from-forks-and-outside-contributors).
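
With many open pull requests, you can generate the comment commands instead of typing each one. This sketch assumes that you use the GitHub CLI and saved its output with `gh pr list --state open --limit 200 --json number,isCrossRepository > prs.json`. The file name and the helper name are hypothetical. It prints the commands without running them, and it leaves out pull requests from forks.

```python
import json
import shlex
import sys

RERUN_COMMENT = "@claude approvals rerun"


def rerun_commands(prs: list) -> list:
    """Hypothetical helper: build one `gh pr comment` command per non-fork pull request."""
    return [
        shlex.join(["gh", "pr", "comment", str(pr["number"]), "--body", RERUN_COMMENT])
        for pr in prs
        # A fork's pull request needs a read-through and a SHA, so handle it by hand.
        if not pr["isCrossRepository"]
    ]


if __name__ == "__main__" and len(sys.argv) == 2:
    # Assumption: the argument is the JSON file saved from `gh pr list`.
    with open(sys.argv[1], encoding="utf-8") as handle:
        for command in rerun_commands(json.load(handle)):
            print(command)
```

The script can't tell which checks have already updated. Run only the printed commands for the pull requests that still need one, because a rerun can discard classifier results.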

### Policy file refusal messages

Fix every refusal, because a single one makes the whole policy file unusable.

This table lists fixes for some messages, identified by their opening words:

| Message | Fix |
| :- | :- |
| "no key of this name is read at this place" | Check the key's spelling and its level against [Top-level keys](/docs/en/approvals-policy#top-level-keys) and [Rule keys](/docs/en/approvals-policy#rule-keys) |
| "this names no fact and no usable classifier" | Check the name against the [facts](/docs/en/approvals-policy#if). For `repo/<name>`, check that `.claude/classifiers/<name>/def.yml` loads, beside the policy file or in a directory above it |
| "a condition has no NOT" | Remove the negation and write the opposite operator instead |
| "a login goes in single quotes inside a condition" | If the word is a login, put it in single quotes, as in `"pr/opened_by = 'ana-acme'"`. For a bot, write `bot:` and its name with no quotes, as in `"pr/opened_by = bot:dependabot"` |
| "no local has this name" | Define the local in this file or a policy file above it. Write a login or a team with no `@` |
| "this is not YAML" | Look near the line that the message names for a quote or bracket that doesn't close, or a tab. Indent with spaces |
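
For "this is not YAML", a rough scan can point at the usual suspects. This is a line-by-line heuristic, not a YAML parser and not the check that Approvals runs, so it can flag valid lines such as a list that spans several lines. The helper name and the sample keys are hypothetical.

```python
import re


def suspect_lines(text: str) -> list:
    """Hypothetical helper: return (line number, reason) pairs worth a closer look."""
    suspects = []
    for number, line in enumerate(text.splitlines(), start=1):
        if line.lstrip().startswith("#"):
            continue  # Skip lines that hold only a comment.
        if re.match(r" *\t", line):
            suspects.append((number, "tab in the indentation"))
        if line.count('"') % 2:
            suspects.append((number, "odd number of double quotes"))
        if line.count("[") != line.count("]") or line.count("{") != line.count("}"):
            suspects.append((number, "brackets don't match on this line"))
    return suspects


# Assumption: `first` and `second` are made-up keys, not policy keys.
SAMPLE = 'version: 1\nfirst: "pr/opened_by = bot:dependabot\n\tsecond: [a, b\n'

for line_number, reason in suspect_lines(SAMPLE):
    print(f"line {line_number}: {reason}")
```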

## A classifier gave no answer or its definition is refused

To see each [classifier](/docs/en/approvals-classifiers) run's state and the reason for a missing answer, open **Classifier results** in Claude's comment on the pull request:

* **A run reached its budget**: split the pull request, or raise the `time` or `cost` budget if it's still below its [maximum](/docs/en/approvals-classifiers#budget)
* **A run had more to read than one run can handle**, for example a large diff: try a smaller pull request
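
To choose where to split a pull request, you can total the changed lines per top-level directory. This is a minimal sketch, assuming that changed lines are a fair stand-in for how much a run has to read. The sample paths, the counts, and the helper name are hypothetical.

```python
from collections import Counter


def lines_by_directory(numstat: str) -> list:
    """Hypothetical helper: total the changed lines per top-level path, largest first.

    `numstat` is the output of `git diff --numstat --no-renames <base>...HEAD`.
    """
    totals = Counter()
    for line in numstat.splitlines():
        added, deleted, path = line.split("\t", 2)
        if added == "-":
            continue  # Git prints "-" in place of line counts for binary files.
        totals[path.split("/", 1)[0]] += int(added) + int(deleted)
    return totals.most_common()


# Assumption: made-up diff output, for illustration only.
SAMPLE = "120\t30\tapi/routes.py\n10\t5\tdocs/guide.md\n40\t0\tapi/models.py\n-\t-\tlogo.png\n"

print(lines_by_directory(SAMPLE))  # [('api', 190), ('docs', 15)]
```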

Then read the title of the **Claude Approvals** check. This table gives the next step for titles about a classifier:

| Title | What to do |
| :- | :- |
| **A classifier definition is not valid**, or **This change breaks a policy file** where a policy file names the classifier | Fix the definition in this pull request. The refusal messages are under **Policy files in this change** |
| **A classifier's definition cannot be used** | Fix the definition on the default branch. A pull request that changes it shows why it's refused |
| **Cannot evaluate: classifier outside advisory** | With a policy file in a subdirectory, some custom classifiers [belong only under `advisory`](/docs/en/approvals-policy#policy-files-in-subdirectories). Move the classifier there |
| **repo/change_risk reached its run limit**, with your classifier's name, or **A classifier reached its run limit** | Push a change to the diff, or comment `@claude approvals rerun` to try again. A rerun can discard every classifier's result, passing ones too |
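
Before you fix a definition, you can list each `def.yml` that a `repo/<name>` reference could point to. This sketch looks for `.claude/classifiers/<name>/def.yml` in the directory that you pass and walks up to the repository's root. It lists every match without deciding which one Approvals uses, and it doesn't check whether a definition loads. The helper name is hypothetical.

```python
import sys
from pathlib import Path


def find_definitions(repo_root: str, policy_dir: str, name: str) -> list:
    """Hypothetical helper: list matching def.yml files, nearest directory first.

    `policy_dir` is relative to the root. Use "." for the root policy file.
    """
    root = Path(repo_root).resolve()
    start = (root / policy_dir).resolve()
    found = []
    for directory in [start, *start.parents]:
        candidate = directory / ".claude" / "classifiers" / name / "def.yml"
        if candidate.is_file():
            found.append(candidate.relative_to(root).as_posix())
        if directory == root:
            break  # Don't search above the repository's root.
    return found


if __name__ == "__main__" and len(sys.argv) == 3:
    # Assumption: the script runs from the repository's root.
    print(find_definitions(".", sys.argv[1], sys.argv[2]))
```

For example, pass `.` and `change_risk` to look up `repo/change_risk` for the root policy file. An empty list means that no definition with that name exists on the searched path.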

## Related resources

* [Work with Claude Approvals on a pull request](/docs/en/approvals-pull-requests): check titles and comment commands
* [Set up Claude Approvals](/docs/en/approvals-setup): requirements, the starter policy, and the required check
* [Claude Approvals policy file reference](/docs/en/approvals-policy): the policy file's keys