# Share session output as artifacts
Source: https://code.claude.com/docs/en/artifacts

Artifacts turn Claude Code's work into live, interactive pages on claude.ai that you can keep private, share with your organization, or publish to a public link.

> [!NOTE]
>
> Artifacts are available on Pro, Max, Ultra, Team, and Enterprise plans. See [Availability](#availability) for the full set of requirements.

An [artifact](https://claude.com/features/artifacts) is a live, interactive web page that Claude Code publishes from your session to a private URL on claude.ai. You open it in a browser, and it updates in place as the session continues. Share it from the page header when you want someone else to see it too.

![An artifact titled Deploy failures by service, with a Share button at the right of the page header. The page is a dashboard of sample data with metric cards, failures by service and cause, a chart of deploys per day, and recent failures.](https://mintcdn.com/claude-code/UCPg5ZI_NTwXUI09/images/artifacts-viewer-light.png?fit=max\&auto=format\&n=UCPg5ZI_NTwXUI09\&q=85\&s=7944147b3367ba3aeb8be7a5cf2f71b6)

## When to use an artifact

Use an artifact when terminal text is the wrong medium for what Claude produced: output that is easier to look at and interact with than to read line by line. Claude builds the page from anything your session can reach, including your codebase and data it pulls through your [connected tools](/docs/en/mcp), so the page can show things that would take paragraphs to describe. For example, ask Claude to:

* Walk a reviewer through a pull request with annotated diffs
* Render a dashboard from data the session already pulled
* Lay out several design or implementation options side by side
* Keep an investigation timeline that fills in while a long task runs
* Send a teammate a link instead of pasting output into Slack
* Publish a status board that [pulls fresh data through MCP connectors](#pull-live-data-with-mcp-connectors) each time someone opens it

See [What you can build](#what-you-can-build) for prompts that match these, and [Pull live data with MCP connectors](#pull-live-data-with-mcp-connectors) for the connector-backed board's prompt.

For an internal tool that needs a backend, deploy it on your own infrastructure instead of publishing an artifact. See [Page constraints](#page-constraints) for what an artifact's page can load.

## Create an artifact

Claude may publish an artifact on its own when the output suits a page, or you can ask for one directly. To ask, name the feature or describe the visual output you want in plain language. A good candidate is anything easier to see than to read as text, such as an annotated diff, a chart, or a set of options to compare. The prompts below are two examples; see [What you can build](#what-you-can-build) for more patterns.

```text wrap theme={null}
Make an artifact that walks through this PR with the diff annotated inline.
```

```text wrap theme={null}
Build a dashboard artifact of last week's deploy failures by service and keep it updated as you investigate.
```

The artifact stays private to you until you [share it](#share-an-artifact).

After the first publish, Claude prints the URL, and your browser opens to the new page.

* **Reopen the page**: press `Ctrl+]` to reopen the session's most recent artifact
* **See this session's artifacts**: a `⧉` pill below the prompt shows the artifact's name, or a count when the session has several. In [fullscreen mode](/docs/en/fullscreen), click it to open the [`/artifacts`](#find-an-artifact-again) list
* **Keep the browser from opening**: set `CLAUDE_CODE_ARTIFACT_AUTO_OPEN=0` in your environment
* **Remote Control**: if you sent the prompt through [Remote Control](/docs/en/remote-control) from claude.ai, Claude Desktop, or the Claude mobile app, no tab opens on the machine running the session. The browser opens there the next time Claude publishes the artifact from a prompt you type at the terminal
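
If you start Claude Code from a wrapper script, you can turn off auto-open for that one launch instead of changing your shell profile. The following is a minimal sketch, assuming the CLI is on your `PATH` as `claude`. The helper names `quiet_env` and `launch_quietly` are hypothetical.

```python
import os
import subprocess


def quiet_env(base=None):
    """Hypothetical helper: copy the environment and turn off auto-open."""
    env = dict(os.environ if base is None else base)
    env["CLAUDE_CODE_ARTIFACT_AUTO_OPEN"] = "0"
    return env


def launch_quietly():
    """Hypothetical helper: run one session and return its exit code."""
    # Assumption: the CLI is on PATH as `claude`.
    return subprocess.run(["claude"], env=quiet_env()).returncode
```

Because `quiet_env` edits a copy, the variable applies only to the session that `launch_quietly()` starts.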

Claude picks the artifact's title and a browser-tab icon that matches what the page is, such as a chart or a calendar. The title appears in your [gallery of artifacts](#find-an-artifact-again) on claude.ai and in shared links. Ask Claude for a specific title or tab icon if you want one.

If Claude responds that it can't publish, or writes a local HTML file without a link, artifacts aren't enabled for your session. Check the [Availability](#availability) requirements. If the terminal shows `Artifacts need a claude.ai login`, see [that error's entry](/docs/en/errors#artifacts-need-a-claude-ai-login) for how to sign in.

### When Claude Code asks before publishing

Depending on your permission mode, a new artifact that Claude publishes in response to a prompt you type can go through without a permission prompt. For a cloud scheduled task, see [When a run publishes an artifact without asking](/docs/en/routines#when-a-run-publishes-an-artifact-without-asking).

Outside `bypassPermissions` mode, a publish needs your approval, or the classifier's review in [auto mode](/docs/en/permission-modes#eliminate-prompts-with-auto-mode), in cases such as these:

| When | What Claude Code does |
| :- | :- |
| The session is in [plan mode](/docs/en/permission-modes#analyze-before-you-edit-with-plan-mode) | Asks before the first publish of each artifact |
| The publish declares runtime capabilities for the page, such as [connector calls](#pull-live-data-with-mcp-connectors) or [file downloads](#offer-a-file-download) | Asks before that publish |
| You shared the artifact publicly | Asks at least once per conversation before changing it, and before each reply to a comment on it |
| Claude publishes in a turn started by a [session-scoped scheduled task](/docs/en/scheduled-tasks) that fired in your session, rather than by a prompt you typed | Asks before the first publish of each artifact |
| Claude publishes from a file it can't read without your approval | Asks before publishing, or refuses the file. An allow rule for the `Artifact` tool doesn't count as approval |
| In [Manual](/docs/en/permission-modes) or `acceptEdits` mode, Claude makes a small change to an artifact's file that it can't edit without your approval, such as a project file in Manual mode | Asks before publishing the change, even if an allow rule covers the `Artifact` tool, because the edit to the file needs your approval |

To let Claude read a file outside your [working directories](/docs/en/permissions#working-directories) without your approval, add its folder as a working directory with [`--add-dir`](/docs/en/cli-reference#cli-flags) at launch or `/add-dir` during the session.
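
The folder to pass is the file's parent, and you only need it when the file sits outside the directory you launch from. This minimal sketch builds the launch command on that basis. It assumes Python 3.9 or later and a CLI named `claude`; the `launch_args` helper and the example paths are hypothetical.

```python
from pathlib import Path


def launch_args(source_file, working_dir):
    """Hypothetical helper: build argv, adding the file's folder if needed."""
    folder = Path(source_file).resolve().parent
    args = ["claude"]  # Assumption: the CLI is on PATH as `claude`.
    # Files already under the working directory need no extra flag.
    if not folder.is_relative_to(Path(working_dir).resolve()):
        args += ["--add-dir", str(folder)]
    return args


# Hypothetical paths: a report stored outside the repository.
print(launch_args("/data/reports/summary.html", "/work/repo"))
```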

If a publish prompt includes a sentence such as `Also makes 1 edit to that file on disk.`, Claude is changing the artifact's file and publishing it in one step. When you approve the prompt, Claude Code publishes the page, then writes the change to your file.

## Update an artifact

Ask Claude to revise the page, or let a long-running task republish as it makes progress. Claude publishes again to the same URL.

```text wrap theme={null}
Add a per-region breakdown below the summary chart and republish.
```

To update an artifact from a different session, give Claude its URL, or attach it with [`/artifacts`](#find-an-artifact-again).

```text wrap theme={null}
Update https://claude.ai/code/artifact/5fbea6f3-... with today's numbers.
```

### Turn off one-step artifact updates

A one-step update is a small change Claude makes to an artifact's file as part of a publish, instead of through an `Edit` or `Write` call.

To turn one-step updates off, set [`CLAUDE_CODE_ARTIFACT_PUBLISH_EDITS`](/docs/en/env-vars) to `0`. This example adds the variable to the `env` block in `~/.claude/settings.json`:

```json theme={null}
{
  "env": {
    "CLAUDE_CODE_ARTIFACT_PUBLISH_EDITS": "0"
  }
}
```

Then quit and relaunch Claude Code, because a running session doesn't reread the variable.
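
If `~/.claude/settings.json` already holds other settings, merge the variable in rather than replacing the file. This is a minimal sketch, assuming the file contains plain JSON with an object at the top level. The `set_env_setting` helper is hypothetical.

```python
import json
from pathlib import Path


def set_env_setting(path, name, value):
    """Hypothetical helper: set one key in the `env` block, keep the rest."""
    path = Path(path).expanduser()
    # Assumption: an existing file is a plain JSON object.
    settings = json.loads(path.read_text(encoding="utf-8")) if path.exists() else {}
    # setdefault creates the `env` block only when it is missing.
    settings.setdefault("env", {})[name] = value
    path.parent.mkdir(parents=True, exist_ok=True)
    path.write_text(json.dumps(settings, indent=2) + "\n", encoding="utf-8")
    return settings
```

Call it as `set_env_setting("~/.claude/settings.json", "CLAUDE_CODE_ARTIFACT_PUBLISH_EDITS", "0")`. The value is the string `"0"`, matching the JSON example.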

## Find an artifact again

Run `/artifacts` in Claude Code to list the artifacts you own and the ones shared with you. The current session's artifacts come first, under **This session**.

Select an artifact, then press one of these keys:

* **`Enter`**: opens it in your browser when it's already attached to the current session, and attaches it when it isn't
* **`o`**: opens it in your browser
* **`c`**: copies its link
* **`d`**: outside a [cloud session](/docs/en/claude-code-on-the-web), permanently deletes an artifact you own after you confirm. Its link stops working for everyone, including you

Claude Code reads the list from your claude.ai account, so `/artifacts` works in a new session and after `/clear`, when an artifact's link has scrolled out of the terminal. In a browser, your gallery at [claude.ai/code/artifacts](https://claude.ai/code/artifacts) lists the artifacts you've created.

## Share an artifact

A new artifact from your session or [cloud scheduled task](/docs/en/routines) starts private. To share it, open the artifact in your browser and use the **Share** control in the page header.

Some viewers can see who published the artifact:

* **Signed-in viewers in your organization**: they see your name in the title menu of an artifact shared within your organization, and in the page header of a public artifact
* **Other viewers of a public link**: they see your username if you've added the artifact to your [Claude profile](https://support.claude.com/en/articles/18519800). Otherwise, they see `Content is user-generated and unverified.` instead of your name

Who you can share with depends on your plan:

* **Within your organization**: on Team and Enterprise plans, grant access to specific people in your organization, or to everyone in it. Viewers sign in to claude.ai as members of your organization to see the page.
* **People with access to a shared folder**: on Team and Enterprise plans, move the artifact to a folder that you own or are an editor of. Move it from the [Artifacts page](https://claude.ai/artifacts), which is available if you can use claude.ai chat. Everyone with access to the folder can then open it, and the folder's owner and editors can change it.
* **Publicly**: share a link that anyone on the internet can open, with no claude.ai sign-in required. On Team and Enterprise plans, an Owner [controls public sharing](#control-public-sharing).

### Link to a specific view

If a page has several views, such as tabs or sections, you can link to one of them directly. Ask Claude for the links:

```text wrap theme={null}
Give me a link to each tab of the deploy failures dashboard.
```

Each link is the artifact's link with an anchor on the end, such as `#overview`.
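
If you already know a page's anchor names, you can assemble the links yourself. This minimal sketch drops any existing anchor before adding a new one. The `view_links` helper, the `EXAMPLE-ID` placeholder, and the `causes` anchor are hypothetical, and a link only lands on a view if the page defines that anchor.

```python
from urllib.parse import urldefrag


def view_links(artifact_url, anchors):
    """Hypothetical helper: map each anchor name to a direct link."""
    base = urldefrag(artifact_url).url  # Strip any existing #fragment.
    return {anchor: f"{base}#{anchor}" for anchor in anchors}


# EXAMPLE-ID and "causes" are hypothetical placeholders.
links = view_links(
    "https://claude.ai/code/artifact/EXAMPLE-ID#overview",
    ["overview", "causes"],
)
print(links["causes"])  # https://claude.ai/code/artifact/EXAMPLE-ID#causes
```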

### Let someone edit with you

On Team and Enterprise plans, you can make someone an editor of an artifact. In its [share dialog](#share-an-artifact), add a person and select **Editor** as their role.

An editor publishes new versions the same way you [update the artifact from another session](#update-an-artifact): they give Claude the artifact's URL, or attach it from [`/artifacts`](#find-an-artifact-again), and Claude pulls the current content and republishes with their changes. Everyone with the page open sees each update live.

## Read an artifact shared with you

When someone shares an artifact with you, you can have Claude read it: give Claude its URL, or attach it from [`/artifacts`](#find-an-artifact-again).

Claude Code can save the page's full source to a local file, which Claude can open.

Claude Code can ask for your approval before the [Artifact tool](/docs/en/tools-reference) reads an artifact in these cases, in addition to any prompt your permission mode or rules call for:

* **Cloud session without network access**: for a [cloud environment](/docs/en/cloud-environments#access-levels), that's the **None** level. In [auto mode](/docs/en/permission-modes#eliminate-prompts-with-auto-mode), the classifier can approve instead; in a [Cowork](https://claude.com/product/cowork) session, the approval is yours alone.
* **Another organization's public artifact**: the tool asks you first, even in auto mode. Where Claude Code can't ask you, such as in `bypassPermissions` mode, the tool can't read one you haven't approved in this conversation. The tool can read these artifacts only while [feature-flag fetching](/docs/en/env-vars#features-that-need-feature-flag-fetching) is on.
* **Unconfirmed owner or network setting**: when Claude Code can't confirm who made the artifact, or can't confirm a cloud session's network setting, it asks, and your approval covers that one request. In [auto mode](/docs/en/permission-modes#eliminate-prompts-with-auto-mode), the classifier can approve or block the read instead of asking you.
* **Plan mode**: in [plan mode](/docs/en/permission-modes#analyze-before-you-edit-with-plan-mode), Claude Code asks before the Artifact tool reads an artifact someone else in your organization made.

When Claude reads the artifact with WebFetch, WebFetch's own [prompting rules](/docs/en/tools-reference#webfetch-tool-behavior) still apply.

## Collect comments on an artifact

To let people in your organization comment on an artifact, open the [share dialog](#share-an-artifact) and give them the **Commenter** role. You can have Claude read their comments and reply to them. You need Claude Code v2.1.221 or later. To have Claude read the comments, do one of these:

* **Ask Claude to read them**: give Claude the artifact's URL and ask for the comments.
* **Send a comment to Claude**: in a thread on the page, send a comment with the **Send to Claude** checkbox selected, or mention `@claude` in a comment. Either way, you activate the thread. Only people who can edit the artifact can send a comment to Claude.

Claude can reply to or resolve only a thread you activated. Threads nobody activated stay open until a person resolves them on the page. People reading a thread see your name on the replies from your session, as `Claude · via <your name>`.

If you share an artifact publicly, people whose only access is the public link don't see its comments and can't add any. Existing comment threads stay on the artifact, and you and its editors can still read and reply to them.

To ask for the comments yourself, give Claude the URL:

```text wrap theme={null}
Read the comments on https://claude.ai/code/artifact/5fbea6f3-... and make the changes the commenters ask for.
```

On Claude Code versions earlier than v2.1.326, [feature-flag fetching](/docs/en/env-vars#features-that-need-feature-flag-fetching) must be on for Claude to read or watch comments.

### Let Claude reply to comments on its own

After your session publishes an artifact, Claude Code watches that artifact for comments. When you send Claude a comment on the artifact, the comment reaches your session right away, and Claude can read the thread and reply without you asking.

Replying to comments without being asked requires Claude Code v2.1.228 or later.
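
The comment features have three version thresholds: v2.1.221, v2.1.228, and v2.1.326. This minimal sketch combines them into one check. It assumes your version string, such as the output of `claude --version`, contains a `major.minor.patch` number. The helper names and the `flag_fetching_on` parameter are hypothetical.

```python
import re


def parse_version(text):
    """Hypothetical helper: pull (major, minor, patch) out of a string."""
    # Assumption: the text contains a dotted major.minor.patch number.
    match = re.search(r"(\d+)\.(\d+)\.(\d+)", text)
    if match is None:
        raise ValueError(f"no version number in {text!r}")
    return tuple(int(part) for part in match.groups())


def comment_features(version_text, flag_fetching_on):
    """Hypothetical helper: report which version requirements are met."""
    version = parse_version(version_text)
    # Versions before 2.1.326 also need feature-flag fetching on.
    flags_ok = version >= (2, 1, 326) or flag_fetching_on
    return {
        "read_comments": version >= (2, 1, 221) and flags_ok,
        "reply_on_its_own": version >= (2, 1, 228) and flags_ok,
    }
```

The sketch compares integer tuples because string comparison would rank `2.1.99` above `2.1.221`.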

Your [permission mode](/docs/en/permission-modes) decides what Claude does when you send Claude a comment:

* **Claude replies on its own**: if you're in a permission mode that lets Claude post the reply without asking you, Claude reads the thread and replies.
* **Claude waits for you**: outside plan mode, when posting the reply [would need your approval](#when-claude-code-asks-before-publishing), you see `Comments are waiting on Artifact: <name>`. Claude then asks you for approval to read the thread, and again to post the reply. If you don't see a notice for a later comment, ask Claude to read and reply.
* **Claude pauses in plan mode**: you see `Comments are waiting on Artifact: <name>`, and Claude doesn't reply until you leave plan mode and ask it to read and reply. You may not see the notice for every comment.

When another editor sends Claude a comment, the comment can also reach a session on your computer, and Claude can read the thread without you asking. Claude can answer in that thread once you've sent your own comment to Claude there.

Once other editors send 60 comments or thread activations on an artifact within an hour, Claude skips their new comments on that artifact until that hour's comments age out.

Run `/tasks` to see the artifacts your session is watching. `/tasks` groups the watches Claude Code started on its own under the **System tasks** row. Press `Enter` on that row to list them.

You can stop Claude from replying on its own in any of these ways:

* **Press Ctrl+C once at an idle, empty prompt**: Claude pauses replying on every artifact your session is watching. Replies start again after you send your next message.
* **Stop the task in `/tasks`**: Claude stops replying on that artifact. Publishing the artifact again doesn't start replies again, and the stop still applies when you resume the session later. You can ask Claude to resume replies on that artifact, but Claude can't always do so.
* **Press `Ctrl+X Ctrl+K` twice within 3 seconds**: the chord that [stops every running background subagent](/docs/en/interactive-mode#general-controls) also stops Claude from replying on every artifact for the rest of the session. Asking Claude to resume replies doesn't undo this stop.

If you see `Stopped watching Artifact: <name>` followed by `(idle)`, `(connection lost)`, or `(made room for a newer watch)`, ask Claude to republish the artifact to restart the watch. A watch that Claude Code started on its own can end after several hours without activity.

## Pull live data with MCP connectors

An artifact can call [MCP connectors](/docs/en/mcp#use-mcp-servers-from-claude-ai) each time someone views it, so the page shows current data rather than a snapshot from the session that built it. Connector calls from artifacts are available on Pro, Max, Ultra, Team, and Enterprise plans and require Claude Code v2.1.209 or later. On earlier versions, Claude publishes the page with whatever data the session gathered while building it.

To create a connector-backed page, name the connector and the data you want in your prompt:

```text wrap theme={null}
Build a dashboard artifact of our open pull requests that pulls the live list through my GitHub connector when the page loads.
```

Use a connector from your claude.ai account. Local MCP servers you configure in Claude Code, such as servers from `.mcp.json`, can supply data while Claude builds the page, but the published page can't call them.

The page fetches data when it loads and can refresh on an interval or when a viewer uses a refresh control on the page. Responses are cached in the viewer's browser, so a reopened page renders from the cached responses immediately, then updates with fresh results.
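
This load order resembles the stale-while-revalidate pattern: show the cached response first, then replace it. The sketch below models that sequence in Python rather than showing the code a published page runs. The `load_section` function, the dictionary cache, the `fetch` callable, and the PR counts are hypothetical stand-ins.

```python
def load_section(key, cache, fetch):
    """Hypothetical model: yield each render of one live section in order."""
    if key in cache:
        yield "cached", cache[key]  # A reopened page renders immediately.
    fresh = fetch()                 # Stands in for the connector call.
    cache[key] = fresh              # Stands in for the browser's cache.
    yield "fresh", fresh


cache = {}
# Hypothetical values: the open PR count changes between visits.
first_visit = list(load_section("open-prs", cache, lambda: 12))
reopened = list(load_section("open-prs", cache, lambda: 9))
print(first_visit)  # [('fresh', 12)]
print(reopened)     # [('cached', 12), ('fresh', 9)]
```

In this model, a viewer who reopens the page briefly sees the previous value before the current one arrives.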

### How connector calls work for viewers

By default, when a published page calls a connector, the call uses the account of the person viewing the page, not the account of the person who published it:

* **Each viewer uses their own connectors**: calls go through the viewing account's connected tools, so two people opening the same dashboard can see different data depending on what their accounts can access. The page never sees anyone's credentials; claude.ai makes the calls on the page's behalf.
* **Viewers approve access first**: claude.ai asks each viewer for permission before the page's first connector call. A viewer who declines, or who hasn't connected a connector the page uses, still sees the page without its live sections.
* **Actions use the viewer's account too**: a page can offer controls that invoke connector tools with side effects, such as posting a message or updating an issue. The action goes through the account of whoever selects the control.

When you plan to share a connector-backed page, ask Claude to include a fallback message in each live section that names the connector it needs. A viewer who's missing the connection then sees what to connect instead of an empty section.

You can [share a connector-backed page](#share-an-artifact) within your organization or publicly, as your plan and organization settings allow. Connector calls don't run for a viewer who opens the public link without signing in to claude.ai, or for a viewer outside your organization. Those viewers see the page without its live sections.
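
The per-viewer conditions in this section can be sketched as one check with a fallback message. This is a simplified model of the default behavior, not claude.ai's logic, and it leaves out organization settings and live sharing. The `Viewer` fields, `render_live_section`, and the message text are hypothetical.

```python
from dataclasses import dataclass
from html import escape


@dataclass
class Viewer:
    """Hypothetical description of the person viewing the page."""
    signed_in: bool
    in_organization: bool
    approved: bool          # Accepted the permission request.
    connectors: frozenset   # Connectors on the viewer's own account.


def render_live_section(viewer, connector, fetch):
    """Hypothetical model: live data if every condition holds, else a fallback."""
    can_call = (
        viewer.signed_in
        and viewer.in_organization
        and viewer.approved
        and connector in viewer.connectors
    )
    if can_call:
        # fetch() stands in for a call made through the viewer's account.
        return f"<section>{escape(fetch())}</section>"
    # Naming the connector tells the viewer what the section needs.
    return f"<section>This section needs the {escape(connector)} connector.</section>"
```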

> [!WARNING]
>
> If you turn on [live sharing](https://support.claude.com/en/articles/17454700-get-started-with-claude-data#h_9b12806a2a) for a dashboard, the calls you share run through your account. Check what data the dashboard shows before you share it.

### The page shows no live data for a viewer

When a connector-backed page renders but its live sections stay empty for a viewer in your organization, work through these causes:

* **The viewer hasn't connected the connector**: they can add it at [claude.ai/customize/connectors](https://claude.ai/customize/connectors), then reload the page.
* **The viewer declined the permission request**: a denial lasts for the rest of that page load. Reloading the page brings the request back.
* **Connector calls are turned off for the organization**: an Owner controls the [**Enable artifact connectors** toggle](#control-connector-calls-from-artifacts) in admin settings.
* **The page calls tool names the connector doesn't expose**: the affected sections stay empty for everyone, including you. This can happen when a page names the individual tools behind a gateway-style connector that exposes only a few tools of its own. Ask Claude to fix the tool names the page calls and publish it again.

## Offer a file download

An artifact can offer [viewers](#share-an-artifact) a file that the page generates, such as a CSV export of a table or a PNG of a chart. Viewers save it through a button or other control built on the downloads capability that claude.ai gives artifacts.

The artifact viewer on claude.ai blocks any download the page starts itself, including links to `data:` or `blob:` URLs. If a page has download buttons built that way, ask Claude to rebuild them with the downloads capability.
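
To see whether a page uses the blocked pattern, you can scan a local copy of its source. This minimal sketch is a heuristic: it flags static `data:` and `blob:` links, plus any use of the browser's `URL.createObjectURL`, which creates `blob:` URLs at runtime. It can miss downloads built other ways. The class and function names are hypothetical.

```python
from html.parser import HTMLParser


class BlockedLinkFinder(HTMLParser):
    """Hypothetical scanner: collect links to data: or blob: URLs."""

    def __init__(self):
        super().__init__()
        self.suspects = []

    def handle_starttag(self, tag, attrs):
        href = dict(attrs).get("href") or ""
        if tag == "a" and href.strip().lower().startswith(("data:", "blob:")):
            self.suspects.append(href)


def find_blocked_downloads(source):
    """Hypothetical helper: return suspect links and script patterns."""
    finder = BlockedLinkFinder()
    finder.feed(source)
    finder.close()
    suspects = list(finder.suspects)
    # Heuristic: this call may feed a download, or only an image or preview.
    if "URL.createObjectURL" in source:
        suspects.append("URL.createObjectURL")
    return suspects


page = '<a href="data:text/csv,a,b" download>Export</a>'
print(find_blocked_downloads(page))  # ['data:text/csv,a,b']
```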

To offer a file, ask for the control and the file format in your prompt:

```text wrap theme={null}
Add a button that downloads this table as a CSV file.
```

Claude declares the downloads capability as part of publishing.

People in your Team or Enterprise organization can save files from most artifacts you share with them, even with the **Viewer** role. If someone with that role can't save a file, try giving them a higher role, such as **Commenter**, in the [share dialog](#share-an-artifact). People outside your organization whose only access is a public link can't use the download control on your page.

## What you can build

An artifact is a web page, so anything you can express in HTML, CSS, and inline JavaScript is in scope. The patterns below come up most often.

### Walk through a change

Ask for a page that renders a diff or a design change with annotations beside the relevant lines, so reviewers can read your reasoning next to the code instead of reconstructing it from a description.

```text wrap theme={null}
Make an artifact that walks through this PR. Render the diff with margin annotations and color-code findings by severity.
```

### Compare alternatives

Ask for several variants on one page so you can evaluate them against each other. This works for layouts, copy, API shapes, or implementation plans.

```text wrap theme={null}
Make an artifact with four distinctly different layouts for the settings panel. Vary density and grouping, and lay them out as a grid with a one-line tradeoff under each.
```

### Tune with interactive controls

Ask for sliders, toggles, or input fields bound to whatever you are adjusting, so you can explore values directly instead of describing them.

```text wrap theme={null}
Build an artifact with sliders for the easing curve, duration, and delay so I can try values on this transition. Show the animation live as I move them.
```

### Bring the result back to your session

An artifact can act as a lightweight editor for a decision you then send back to Claude. Ask for an export control that produces text you can paste into the terminal, so the result of interacting with the page flows back into the session instead of staying on the page.

```text wrap theme={null}
Make a triage board artifact with each open issue as a draggable card across Now, Next, Later, and Cut columns. Add a "Copy as prompt" button that gives me the final ordering to paste back here.
```

### Track work in progress

Ask Claude to keep an artifact current while a long task runs, so anyone with the link can follow along without reading the terminal.

```text wrap theme={null}
Turn this migration plan into a checklist artifact. Check items off as you complete them and add a note for anything you skip.
```

## Improve the visual design

When Claude builds an artifact, it looks for an existing design system in your project before choosing its own palette, typography, and layout. Design tokens are the named color, typography, and spacing values your design system reuses.

To keep artifacts consistent with your product's branding, record your design tokens where Claude can find them, such as the project's [CLAUDE.md](/docs/en/memory) or a theme file in your repository:

```markdown theme={null}
## Design system

- Colors: primary #1a4d8f, accent #f59e0b, surface #f8fafc
- Typography: Inter for body, JetBrains Mono for code
- Spacing: 8px scale, 6px border radius
```

Your design system takes precedence over Claude's own choices, and your prompt takes precedence over both. The heading and format above are an example; any clear list of colors, fonts, and spacing works.
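
You can think of this order as a layered lookup in which the first layer that names a token wins. The sketch below only illustrates the precedence; it isn't how Claude reads your files. The design system values come from the example above, while the token keys, the defaults, and the prompt override are hypothetical.

```python
from collections import ChainMap

# Hypothetical choices Claude might make on its own.
claude_defaults = {"primary": "#333333", "accent": "#777777", "shadow": "none"}
# Colors from the design system example.
design_system = {"primary": "#1a4d8f", "accent": "#f59e0b"}
# Hypothetical prompt: "use #dc2626 as the accent color".
prompt = {"accent": "#dc2626"}

# ChainMap returns the value from the first mapping that has the key.
tokens = ChainMap(prompt, design_system, claude_defaults)
print(tokens["accent"])   # #dc2626, from the prompt
print(tokens["primary"])  # #1a4d8f, from the design system
print(tokens["shadow"])   # none, from Claude's own choices
```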

For typography, Claude can load a typeface from Google Fonts. Claude inlines any other typeface as a `@font-face` data URI and gives every typeface a fallback stack, so the page still renders if a font doesn't load. To use a specific typeface, name it in your prompt or your design system.
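
To show what an inlined typeface with a fallback stack can look like, this minimal sketch builds the CSS from a font file's bytes. It assumes a WOFF2 font. The `inline_font_css` helper, the family name, and the fallback stack are hypothetical, and the CSS Claude writes may differ.

```python
import base64


def inline_font_css(family, font_bytes, fallback="system-ui, sans-serif"):
    """Hypothetical helper: embed a font and declare a fallback stack."""
    encoded = base64.b64encode(font_bytes).decode("ascii")
    # Assumption: the bytes are a WOFF2 file.
    face = (
        f'@font-face {{ font-family: "{family}"; '
        f'src: url("data:font/woff2;base64,{encoded}") format("woff2"); }}'
    )
    # The browser uses the fallback fonts if the embedded one fails to load.
    body = f'body {{ font-family: "{family}", {fallback}; }}'
    return face + "\n" + body
```

Pass it the bytes of your font file, for example from `pathlib.Path.read_bytes`. Base64 makes the embedded font about a third larger than the file.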

## Start an artifact from a template

The [artifact templates](https://support.claude.com/en/articles/17153992-what-are-artifacts-and-how-do-i-use-them#h_11d5a9a5fa) on your claude.ai account also work from Claude Code. For example, use the [Claude Design](https://support.claude.com/en/articles/14604416-get-started-with-claude-design) template for a visual design, or the [Claude Docs](https://support.claude.com/en/articles/16923645-get-started-with-claude-docs) template for a document other people will read and edit. Your account can include others, such as Sheets, Whiteboards, or Data. To see which ones your session has, ask Claude to list the artifact templates available to you.

To use a template from Claude Code, you need:

* A session where [artifacts are available](#availability).
* On Team and Enterprise plans, the template turned on for your organization. If it's off, ask an Owner to [turn the template on](https://support.claude.com/en/articles/16994751-artifacts-admin-guide-for-team-and-enterprise-plans#h_6e06d8f1a8) under [**Organization settings > Artifacts**](https://claude.ai/admin-settings/artifacts) on claude.ai.
* On Enterprise plans with custom roles, a role that [includes the template](https://support.claude.com/en/articles/16994751-artifacts-admin-guide-for-team-and-enterprise-plans#h_d830917488).
* For the Docs and Sheets templates, the [Claude Docs connector](#write-a-document-with-claude-docs), which Claude uses to write the content of both. If you [turned the connector off](/docs/en/mcp#disable-claude-ai-connectors), turn it back on first.
* Claude Code v2.1.265 or later, if you start the Design template with its [`/design` command](#draft-a-design-canvas).

To start from a template, name it or describe what you want, such as "write this plan up as a doc for the team" or "make a shared task spreadsheet". Claude picks the matching template, fills it from your request and from what the session already has, and gives you the link. To get a file instead, name the format, such as `.csv`.

To edit the artifact yourself, open the link, which goes to that template's editor on claude.ai. You can also keep asking Claude for changes from your session. For export formats, see [View and export](https://support.claude.com/en/articles/17153992-what-are-artifacts-and-how-do-i-use-them#h_1403132eb8).

### Draft a design canvas

To mock up a UI, a screen flow, a landing page, or a poster rather than build a page, run `/design` with a brief. Claude drafts the design as artboards on one canvas and publishes the canvas as a Claude Design artifact. The brief names what you want drawn:

```text wrap theme={null}
/design a settings screen for a mobile banking app
```

Open the published artifact in a desktop browser to review the artboards. Select an element on an artboard to change it; your edits save automatically. You can export each artboard as PNG or PDF.

### Write a document with Claude Docs

Claude Docs reaches Claude Code as a claude.ai [connector](/docs/en/mcp#use-mcp-servers-from-claude-ai) rather than a command. When it's connected, `/mcp` lists it as `claude.ai Claude Docs`. A request for a document meant for other people, such as a spec, a proposal, or a write-up of the plan you worked through in the session, then goes to Claude Docs instead of an artifact page. Claude gives you the doc's link once it's drafted.

A document that belongs in the codebase, such as a README, stays a file. To get a file for something Claude would otherwise put in Claude Docs, name the format, such as `.docx` or a Markdown file in the repository. To turn off only the `claude.ai Claude Docs` connector, see [Disable claude.ai connectors](/docs/en/mcp#disable-claude-ai-connectors). Keep the connector on if you use the Sheets template, which needs it too.

## Sync a design system from your repository

[`/design-sync`](/docs/en/commands#all-commands) publishes the components in a React design system's repository to claude.ai as a [Design System artifact](https://support.claude.com/en/articles/14604397), so your designs use your real components.

Run `/design-sync` at the Claude Code prompt in the repository, optionally with a hint such as the design system's name:

```text wrap theme={null}
/design-sync Acme DS
```

If the repository has no earlier sync, Claude asks you to confirm a name, creates a new artifact, and gives you its link. A first-time sync verifies every component and can take a few hours on a large repository. The new artifact is private to you until you [share it](#share-an-artifact). To keep syncing to the same artifact, do the following:

* **Change the design system in the code**: the artifact's page is read-only after a sync, so edit the code and run `/design-sync` again.
* **Commit `.design-sync/artifact.json`**: Claude records the artifact's link in this file, so you and your teammates update the same artifact on later syncs.
* **Let teammates sync**: on Team and Enterprise plans, make them [editors](#let-someone-edit-with-you) of the artifact so their syncs can publish to it.

### Sync to a design system that moved from standalone Claude Design

If your repository synced to standalone Claude Design at claude.ai/design, which has closed, find the artifact that your design system moved to and give `/design-sync` its link.

**1. Find the artifact's link**

Open [**Design systems** settings](https://claude.ai/settings/design-systems) on claude.ai, select the design system, and copy the artifact's link. If the design system is missing or tagged **Standalone**, your next step depends on who owns it:

* **You own it**: check [whether and how you can move it](https://support.claude.com/en/articles/17440474-move-from-standalone-claude-design-to-claude), then repeat this step.
* **Someone else owns it**: ask for the link. If it hasn't moved, send them the [move guide](https://support.claude.com/en/articles/17440474-move-from-standalone-claude-design-to-claude).

**2. Get edit access to the artifact**

If someone else owns the artifact, ask them to make you an [editor](#let-someone-edit-with-you).

**3. Start the sync**

Run `/design-sync`.

**4. Give Claude the artifact's link**

When Claude asks where to sync, answer with the artifact's link. If the sync stops without asking, check the [`/design-sync` requirements](#design-sync-requirements).

**5. Check the files and confirm**

You can't undo this sync's changes to the artifact. When Claude shows the artifact's link and the files to replace or remove, decide whether you need the current versions of those files:

* **You don't need them**: confirm.
* **You need them or aren't sure**: decline, open the artifact's link, and select **Duplicate** in the title menu to keep a backup. If **Duplicate** is unavailable, ask the owner to duplicate the artifact. Then run `/design-sync` again and confirm.

To sync to a new artifact instead, ask for a new Design System artifact when Claude asks where to sync. If the old design system has already moved or moves later, you end up with two artifacts for one design system.

### Check why `/design-sync` didn't publish an artifact

If `/design-sync` says it can't publish, offers only to build locally, or ends by saying it can't reach standalone projects, fix whichever of these requirements you're missing. Then start a new session and run `/design-sync` again.

| Check | What you need |
| :- | :- |
| Version | Claude Code v2.1.334 or later, or v2.1.329 or later with [feature-flag fetching](/docs/en/env-vars#features-that-need-feature-flag-fetching) on |
| Telemetry or feature flags off | Claude Code v2.1.334 or later if you keep `DISABLE_TELEMETRY`, `DO_NOT_TRACK`, or `CLAUDE_CODE_DISABLE_FEATURE_FLAGS` set, so update if your version is earlier. To publish with one of them set, also leave `ANTHROPIC_BASE_URL` unset or pointing at `api.anthropic.com`. |
| Session | A local session where [artifacts are available](#availability) for your plan and sign-in. [Cloud sessions](/docs/en/claude-code-on-the-web) and [`claude remote-control`](/docs/en/remote-control) sessions can't sync to an artifact. |
| First artifact on Team or Enterprise | **Design systems** turned on under [**Organization settings > Artifacts**](https://claude.ai/admin-settings/artifacts), plus the [**Design systems** capability](https://support.claude.com/en/articles/16994751-artifacts-admin-guide-for-team-and-enterprise-plans#h_d830917488) if your organization uses custom roles. The setting is off by default on Enterprise. If you're missing the setting or the capability, ask an Owner. |
| Existing artifact | You own the artifact or are an [editor](#let-someone-edit-with-you), and it has no [public link](#share-an-artifact). The owner can make you an editor or remove the public link. |
| Size | At most 4,080 published files and 256 MiB in total. Count up to two files per component, plus the moved files on your first sync after a [move from standalone](#move-a-design-system-from-standalone-claude-design). To fit, tell Claude which components to exclude, and commit the `.design-sync/config.json` change. Before v2.1.334, a sync can stop at about 1,000 files, so update Claude Code. |
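
The version, telemetry, and file-count rows interact, so it can help to see them as code. This is a rough sketch of the table rather than the check Claude Code runs. Both function names are hypothetical. You pass in the variables you have set and whether feature-flag fetching is on.

```python
from urllib.parse import urlparse

MAX_FILES = 4080
OPT_OUT_VARS = (
    "DISABLE_TELEMETRY",
    "DO_NOT_TRACK",
    "CLAUDE_CODE_DISABLE_FEATURE_FLAGS",
)


def version_and_env_ok(version: str, env: dict, flag_fetching: bool) -> bool:
    """Hypothetical helper covering the version and telemetry rows."""
    parts = tuple(int(part) for part in version.lstrip("v").split("."))
    if any(name in env for name in OPT_OUT_VARS):
        base_url = env.get("ANTHROPIC_BASE_URL")
        base_ok = not base_url or urlparse(base_url).hostname == "api.anthropic.com"
        return parts >= (2, 1, 334) and base_ok
    return parts >= (2, 1, 334) or (flag_fetching and parts >= (2, 1, 329))


def max_components(moved_files: int = 0) -> int:
    """Hypothetical helper: worst-case capacity at two files per component."""
    return max(0, (MAX_FILES - moved_files) // 2)


print(version_and_env_ok("2.1.330", {}, True))                      # True
print(version_and_env_ok("2.1.330", {"DO_NOT_TRACK": "1"}, False))  # False
print(max_components())                                             # 2040
print(max_components(moved_files=500))                              # 1790
```

The capacity estimate covers only the file count. The 256 MiB limit applies separately.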

## Page constraints

Each artifact is served under a strict Content Security Policy (CSP) that limits what the page can do.

| Constraint | Effect |
| :- | :- |
| External fonts and scripts | The page can load typefaces from Google Fonts. It can load scripts from [six public CDN hosts](/docs/en/network-config#third-party-hosts-for-artifact-fonts-and-libraries): cdnjs, Tailwind, jQuery, unpkg, Plotly, and selected paths on jsDelivr such as `/npm/`. |
| Other external requests | The CSP blocks scripts from any other host. An image from your server, or a `fetch`, XHR, or WebSocket call to your API, also fails. [Connector calls](#pull-live-data-with-mcp-connectors) go through claude.ai, which makes the network call itself. |
| Downloads | To let people save a file the page generates, Claude declares the downloads capability. See [Offer a file download](#offer-a-file-download). |
| Source file types | Claude publishes the page as HTML. [Publishing fails](/docs/en/errors#the-source-file-is-not-valid-utf-8-text) if the page doesn't decode as text or contains the replacement character `U+FFFD`. |
| Source location | A file at a path that names a network host is refused without being read. See [Not published: that file is on a network share](/docs/en/errors#not-published-that-file-is-on-a-network-share) for which paths are refused and the mapped-drive exception on Windows. |
| Rendered size | The rendered page must be 23 MiB or smaller. A page over 16 MiB requires Claude Code v2.1.348 or later. Large embedded images are the usual cause when a publish fails for size. |
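
Several of these constraints can be spotted in the HTML before publishing. This sketch is an approximation, and its names are hypothetical. It decodes the source as UTF-8, or as UTF-16 when it starts with a little-endian UTF-16 byte-order mark, and takes the rendered page's size as an input. It lists external script hosts for you to compare against the allowed CDNs rather than hard-coding them.

```python
import codecs
from html.parser import HTMLParser
from urllib.parse import urlparse

MIB = 1024 * 1024


class ExternalRefs(HTMLParser):
    """Hypothetical helper: collect hosts named in img and script src values."""

    def __init__(self) -> None:
        super().__init__()
        self.hosts = {"img": set(), "script": set()}

    def handle_starttag(self, tag, attrs):
        # Relative paths and data URIs have no hostname, so they are skipped.
        host = urlparse(dict(attrs).get("src") or "").hostname
        if host and tag in self.hosts:
            self.hosts[tag].add(host)


def check_page(data: bytes, rendered_size: int) -> list:
    """Hypothetical helper: return notes about likely publishing problems."""
    encoding = "UTF-16" if data.startswith(codecs.BOM_UTF16_LE) else "UTF-8"
    try:
        text = data.decode(encoding)
    except UnicodeDecodeError:
        return [f"not valid {encoding} text"]

    notes = []
    if "\ufffd" in text:
        notes.append("contains U+FFFD")
    if rendered_size > 23 * MIB:
        notes.append("larger than 23 MiB")
    elif rendered_size > 16 * MIB:
        notes.append("needs Claude Code v2.1.348 or later")

    refs = ExternalRefs()
    refs.feed(text)
    notes += [f"image likely blocked: {h}" for h in sorted(refs.hosts["img"])]
    notes += [f"check script host: {h}" for h in sorted(refs.hosts["script"])]
    return notes


print(check_page(b'<img src="https://example.com/logo.png">', rendered_size=1024))
# ['image likely blocked: example.com']
```

A static scan like this can't see `fetch`, XHR, or WebSocket calls that scripts make at run time.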

Generating an artifact uses output tokens like any other response, and a styled page is more token-intensive than the same content as terminal text. Inline CSS, JavaScript for interactive controls, and especially images embedded as data URIs are the main contributors. To reduce an artifact's token cost:

* Prefer SVG, or HTML and CSS, for diagrams over embedded raster images
* Omit interactivity you do not need
* Have the page summarize large datasets rather than inline them in full
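
The first and last tips combine well: aggregate the data, then draw the aggregate as inline SVG. This sketch uses made-up sample rows and a hypothetical `bar_chart` helper, and it treats character count as a rough proxy for output tokens.

```python
import json
from collections import Counter
from html import escape

# Made-up sample data: one row per failed deploy.
rows = [
    {"service": service, "deploy": number}
    for service, total in (("api", 500), ("web", 300), ("worker", 200))
    for number in range(total)
]


def bar_chart(counts: dict, width: int = 300, row_height: int = 24) -> str:
    """Hypothetical helper: render counts as a horizontal SVG bar chart."""
    largest = max(counts.values())
    shapes = []
    for index, (label, count) in enumerate(sorted(counts.items())):
        y = index * row_height
        bar_width = round(width * count / largest)  # Scale to the largest bar.
        shapes.append(
            f'<text x="0" y="{y + 16}">{escape(label)} ({count})</text>'
            f'<rect x="120" y="{y + 4}" width="{bar_width}" height="{row_height - 8}"/>'
        )
    height = row_height * len(counts)
    return f'<svg viewBox="0 0 {width + 120} {height}">{"".join(shapes)}</svg>'


summary = Counter(row["service"] for row in rows)
svg = bar_chart(summary)

# Assumption: fewer characters roughly means fewer output tokens.
print("inlined rows:", len(json.dumps(rows)), "characters")
print("summary chart:", len(svg), "characters")
```

The chart's size grows with the number of categories, not the number of rows.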

## Availability

Artifacts require every condition below. When one is not met, Claude writes a local HTML file instead or says it cannot publish.

| Requirement | Available when |
| :- | :- |
| Plan | Pro, Max, Ultra, Team, or Enterprise. On Pro, Max, and Ultra plans, artifacts are private to you until you share them, and no admin management applies. On Team and Enterprise plans, artifacts are on by default, and an Owner can [turn them off for the organization](#manage-artifacts-for-your-organization) in claude.ai admin settings. |
| Authentication | The session is backed by a claude.ai account: sign in with `/login` in the CLI or desktop app. Claude Tag sessions need no sign-in step. Sessions using an API key, [gateway token](/docs/en/llm-gateway), or cloud-provider credential cannot publish. |
| Model provider | Anthropic API. Not available on [Amazon Bedrock](/docs/en/amazon-bedrock), [Google Cloud's Agent Platform](/docs/en/google-vertex-ai), or [Microsoft Foundry](/docs/en/microsoft-foundry). |
| Organization policy | Neither HIPAA nor [Zero Data Retention](/docs/en/zero-data-retention) is enabled for the organization. |
| Encryption keys | The organization doesn't use [customer-managed encryption keys](https://platform.claude.com/docs/en/manage-claude/cmek-coverage-claude-enterprise) (CMEK), or an Owner has [turned artifacts on](#enable-or-disable-artifacts) for the organization. |
| Surface | Claude Code CLI, [VS Code extension](/docs/en/vs-code), the Claude desktop app version 1.13576.0 or later, or a [cloud session](/docs/en/claude-code-on-the-web). [Claude Tag](https://claude.com/docs/claude-tag/overview) sessions can also publish artifacts when both Claude Tag and artifacts are enabled for the organization. Sessions served by [`claude remote-control`](/docs/en/remote-control) can publish artifacts when you started the session yourself. Requires Claude Code v2.1.281 or later. |
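
The rows combine with a logical AND, while the encryption row contains an OR. This sketch models that reading of the table. The `Session` fields and values are hypothetical, the surface row is reduced to a single flag, and this isn't the check Claude Code performs.

```python
from dataclasses import dataclass


@dataclass
class Session:
    """Hypothetical description of a session, one field per table condition."""

    plan: str = "Pro"
    claude_ai_account: bool = True
    anthropic_api: bool = True
    hipaa: bool = False
    zero_data_retention: bool = False
    cmek: bool = False
    owner_turned_on: bool = False
    supported_surface: bool = True  # Simplification of the surface row.


def unmet_requirements(session: Session) -> list:
    """Return the table rows that the session fails, in table order."""
    checks = {
        "Plan": session.plan in {"Pro", "Max", "Ultra", "Team", "Enterprise"},
        "Authentication": session.claude_ai_account,
        "Model provider": session.anthropic_api,
        "Organization policy": not (session.hipaa or session.zero_data_retention),
        # CMEK blocks artifacts only until an Owner turns them on.
        "Encryption keys": not session.cmek or session.owner_turned_on,
        "Surface": session.supported_surface,
    }
    return [row for row, passed in checks.items() if not passed]


print(unmet_requirements(Session(plan="Enterprise", cmek=True)))
# ['Encryption keys']
```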

Artifacts are off by default in these cases:

* In organizations that use CMEK
* In the [Agent SDK](/docs/en/agent-sdk/overview), the GitHub Action, and MCP-server contexts
* When you run Claude Code with the [`-p` flag](/docs/en/headless) from your own terminal or scripts
* When the [`CLAUDE_CODE_DISABLE_NONESSENTIAL_TRAFFIC`](/docs/en/env-vars) variable is set

Your organization's policy determines whether artifacts are allowed, and Claude Code loads that policy from `api.anthropic.com`. When Claude Code can't load the policy, artifacts are unavailable, and Claude says why when you ask for one.

If your traffic goes through a proxy, VPN, or web filter, ask whoever runs it to allow `api.anthropic.com`. Claude Code keeps retrying in the background, and artifacts become available once the policy loads and allows them.
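
A quick probe can help separate a network block from a policy decision. This sketch requests the host's root URL, which is an assumption made for illustration and not the endpoint Claude Code uses to load the policy. The `probe` function is hypothetical.

```python
import urllib.error
import urllib.request


def probe(url: str = "https://api.anthropic.com/", timeout: float = 10.0) -> str:
    """Hypothetical helper: report whether an HTTP response comes back."""
    # Assumption: the root URL is enough to test reachability.
    # urllib picks up proxy settings such as HTTPS_PROXY from the environment.
    try:
        with urllib.request.urlopen(url, timeout=timeout) as response:
            return f"HTTP {response.status}"
    except urllib.error.HTTPError as error:
        # An error status still means that something answered the request.
        return f"HTTP {error.code}"
    except OSError as error:
        # DNS, TLS, proxy tunnel, and timeout failures end up here.
        return f"unreachable: {error}"
```

An `unreachable` result from `probe()` points to the network path. An HTTP status is weaker evidence, because a filter that intercepts TLS can answer with its own block page.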

## Disable artifacts

To turn artifacts off for your own sessions regardless of your organization's setting, use any of these methods:

| Where | What to do |
| :- | :- |
| [`/config`](/docs/en/commands#all-commands) | Turn the **Artifacts** row off, which writes [`"enableArtifact": false`](/docs/en/settings-reference#enableartifact) to your user settings |
| [Settings file](/docs/en/settings) | Set `"enableArtifact": false`. The deprecated `"disableArtifact": true` also turns artifacts off |
| [Environment variable](/docs/en/env-vars) | Set `CLAUDE_CODE_DISABLE_ARTIFACT=1` |
| [Permission rule](/docs/en/permissions) | Add `Artifact` to `permissions.deny`. To restrict artifact reads instead, add a [`WebFetch(domain:claude.ai)` rule](/docs/en/permissions#allow-or-deny-every-fetch) to `deny` or `ask` |
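
To script the settings-file or permission-rule method, merge the change into the file so that existing keys survive. This is a minimal sketch with a hypothetical `disable_artifacts` helper, and it assumes the settings file is plain JSON.

```python
import json
from pathlib import Path


def disable_artifacts(path: Path, use_permission_rule: bool = False) -> dict:
    """Hypothetical helper: turn artifacts off in one settings file."""
    # Assumption: the file is plain JSON, or doesn't exist yet.
    settings = json.loads(path.read_text(encoding="utf-8")) if path.exists() else {}

    if use_permission_rule:
        deny = settings.setdefault("permissions", {}).setdefault("deny", [])
        if "Artifact" not in deny:  # Avoid a duplicate rule on repeated runs.
            deny.append("Artifact")
    else:
        settings["enableArtifact"] = False

    path.parent.mkdir(parents=True, exist_ok=True)
    path.write_text(json.dumps(settings, indent=2) + "\n", encoding="utf-8")
    return settings
```

For example, `disable_artifacts(Path(".claude/settings.local.json"))` adds `"enableArtifact": false` to that file. Either method is enough on its own.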

Once you turn artifacts off in a [`--settings`](/docs/en/cli-reference#cli-flags) file or with `CLAUDE_CODE_DISABLE_ARTIFACT`, or your administrator turns them off in [managed settings](/docs/en/server-managed-settings), no settings file turns them back on.

You can also set `"enableArtifact": false` in a project's [`.claude/settings.json` or `.claude/settings.local.json`](/docs/en/settings#where-claude-code-looks-for-each-file) to turn artifacts off for sessions that load that file. An `"enableArtifact": true` in either file doesn't turn them back on. Honoring the key in project and local settings requires Claude Code v2.1.242 or later.
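
One way to read these rules is that an off value wins over an on value. This sketch assumes that holds for every loaded settings file, which is a simplification: this page doesn't spell out every combination. The `turned_off` function is hypothetical.

```python
def turned_off(loaded_settings: list, env: dict) -> bool:
    """Hypothetical model: True if any source turns artifacts off."""
    if env.get("CLAUDE_CODE_DISABLE_ARTIFACT") == "1":
        return True
    # Assumption: one off value in any loaded file wins, whatever its scope.
    return any(
        settings.get("enableArtifact") is False
        or settings.get("disableArtifact") is True  # Deprecated key.
        for settings in loaded_settings
    )


project = {"enableArtifact": False}  # .claude/settings.json
local = {"enableArtifact": True}     # .claude/settings.local.json
print(turned_off([project, local], env={}))  # True
```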

## Manage artifacts for your organization

Owners on Team and Enterprise plans control artifacts from [claude.ai admin settings](https://claude.ai/admin-settings/artifacts). Artifact content is stored on Anthropic-operated infrastructure.

### Enable or disable artifacts

To enable or disable artifacts for the whole organization, go to [**Organization settings > Artifacts**](https://claude.ai/admin-settings/artifacts) and use the **Artifacts** toggle. On Enterprise plans with role-based access control, you can also limit artifacts to specific roles: go to [**Organization settings > Roles**](https://claude.ai/admin-settings/roles), edit a role, and set the **Artifacts** permission.

### Control connector calls from artifacts

[Connector calls from artifacts](#pull-live-data-with-mcp-connectors) have their own toggle, separate from the **Artifacts** toggle that turns artifacts on or off. Go to [**Organization settings > Capabilities**](https://claude.ai/admin-settings/capabilities) and use the **Enable artifact connectors** toggle. The same toggle governs connector calls from artifacts created in claude.ai conversations.

### Control public sharing

Public sharing is off by default on Team and Enterprise plans. If your organization uses customer-managed encryption keys (CMEK), members can't share artifacts publicly.

To let members publish artifacts to public links that anyone can view without signing in, go to [**Organization settings > Artifacts**](https://claude.ai/admin-settings/artifacts) and turn on **External sharing** under the **Artifacts** toggle. Turning it back off blocks access through existing public links without changing each artifact's audience; access resumes if you re-enable it.
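
The behavior is easier to predict if you think of the artifact's audience and the toggle as two separate conditions: turning the toggle off blocks the link without changing the audience. This small model is not a description of the service, and all of its names are hypothetical.

```python
def public_link_works(audience: str, external_sharing: bool) -> bool:
    """Hypothetical model: the link works only when both conditions hold."""
    return audience == "public" and external_sharing


audience = "public"  # Never modified by the organization toggle.
for external_sharing in (True, False, True):
    print(public_link_works(audience, external_sharing))  # True, False, True
```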

### Set a retention policy on Enterprise plans

To set how long artifacts are kept before automatic deletion, go to [**Organization settings > Data and privacy**](https://claude.ai/admin-settings/data-privacy-controls). You can set separate retention periods for artifacts that are still private to their author and artifacts that have been shared.

### Audit artifact activity with the Compliance API

On Enterprise plans, query the Compliance API's [Activity Feed](https://platform.claude.com/docs/en/manage-claude/compliance-activity-feed) to see who published, shared, or deleted an artifact. To find the activity types to filter by, expand `activity_types` in the [Activity Feed reference](https://platform.claude.com/docs/en/api/compliance/activities/list) and look for names that contain `artifact`.

### Allowlist the viewer domain

The viewer on claude.ai loads each artifact from a sandboxed `*.claudeusercontent.com` origin. If your organization restricts outbound network access, add that domain to your allowlist alongside `claude.ai`. See [Network access requirements](/docs/en/network-config#network-access-requirements) for the full list.
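
This sketch shows why an entry for `claude.ai` alone doesn't cover the viewer. It assumes your allowlist uses shell-style wildcards, which varies by product, and the subdomain in the example is made up.

```python
from fnmatch import fnmatchcase


def allowed(host: str, allowlist: list) -> bool:
    """Hypothetical helper: match a hostname against wildcard patterns."""
    # Assumption: patterns are lowercase and use shell-style wildcards.
    return any(fnmatchcase(host.lower(), pattern) for pattern in allowlist)


viewer_host = "example.claudeusercontent.com"  # Made-up subdomain.
print(allowed(viewer_host, ["claude.ai"]))                             # False
print(allowed(viewer_host, ["claude.ai", "*.claudeusercontent.com"]))  # True
```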

Artifacts can also load fonts and JavaScript libraries from [third-party hosts](/docs/en/network-config#third-party-hosts-for-artifact-fonts-and-libraries).

### List and delete artifacts with the Compliance API

On Enterprise plans, use the Compliance API's [artifact endpoints](https://platform.claude.com/docs/en/api/compliance/apps/code/artifacts) to list your organization's artifacts, download a version's content, or delete an artifact.

## Related resources

* Browse [prompting patterns and workflows](/docs/en/prompt-library) that pair with artifacts
* Turn an artifact prompt you reuse into a [skill](/docs/en/skills) so you can invoke it as a command
* [Connect MCP servers](/docs/en/mcp) so Claude can pull data into an artifact while it builds the page