# Best practices for Claude Code
Source: https://code.claude.com/docs/en/best-practices

Get more out of Claude Code: tell Claude what it can't see, give it a check to run, and enforce the rules that can't have exceptions.

Claude Code is built so that, in most cases, your first plain prompt in a fresh session does the right thing without any setup on your part.

For example:

* New terminal and VS Code sessions start in [auto mode](/docs/en/permission-modes#eliminate-prompts-with-auto-mode), so commands run without you approving each one.
* Claude can delegate to [subagents](/docs/en/sub-agents), so your main conversation stays focused while independent work happens in parallel.
* Your conversation is compacted automatically before the context window fills, so a long session keeps going without you managing it.

This page covers what to do when the defaults aren't enough. That usually happens when your project has knowledge, rules, or constraints that Claude can't see from the code alone:

* A deploy process that lives in someone's head
* A file that must never be read
* A check that has to pass before anything counts as done
* A budget you need to stay under

No default can know those things about your project, so this is where a small amount of setup on your side pays off.

When a session doesn't go the way you expected, the cause is almost always one of these:

* Claude built something different from what you had in mind, or it has to rediscover the same fact at the start of every session. It's missing information it can't get from reading the repo. See [Tell Claude what it can't see](#tell-claude-what-it-cant-see).
* Claude said it was done and it wasn't quite, usually because it had no way to check its own work. See [Give Claude a check to run](#give-claude-a-check-to-run).
* Claude did something that must never happen in this repo, or skipped a step that must always happen. A prompt alone can't guarantee either of those. See [Enforce the rules that can't have exceptions](#enforce-the-rules-that-cant-have-exceptions).
* Claude got it right, but it took more time, tokens, or permission prompts than the task was worth. See [Change a default](#change-a-default).

[Let Claude run without you](#let-claude-run-without-you) applies the same four points to unattended runs, and [What you can stop doing](#what-you-can-stop-doing) lists the advice that current models have made unnecessary.

> [!NOTE]
>
> Setup for a whole team is on a separate page: [Set up Claude Code for your organization](/docs/en/admin-setup).

## Deterministic and non-deterministic instructions

Every instruction you give Claude Code is one of two kinds:

1. Non-deterministic: you write the instruction, and Claude (the model) reads it. This can be your prompt, `CLAUDE.md`, or a skill. The model then decides what to do with it. It usually follows the instruction, and current models are good at understanding your intent without much context, but there's no *guarantee*.
2. Deterministic: you configure the instruction, and Claude Code (the harness) applies it instead of leaving it to the model. This can be a hook, a deny rule, or a managed setting.

Most things in Claude Code come in both forms:

| | Non-deterministic (Claude decides) | Deterministic (you configure) |
| :- | :- | :- |
| What to do | Your prompt, `CLAUDE.md`, skills Claude picks up itself | Hooks, and which skills only you can start |
| What it can touch | Auto mode's classifier | Deny rules, managed settings |
| When it's done | A request for evidence, `/goal`, `/code-review` | Tests, typecheck, a `Stop` hook, CI |
| How much it spends | Effort level, Claude's own pace | `--max-turns` or [`--max-budget-usd`](/docs/en/cli-reference#cli-flags) with `-p`, a [spend limit](/docs/en/costs) you've set |
| Who has the last word | Claude's summary of what it did | Branch protection, a person who approves the merge |
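The spending row fits both forms into a single command. A minimal sketch, using the two flags from the table: the wrapper name `capped_run` is hypothetical, and the limits of 15 turns and 2.00 USD are placeholders.

```bash theme={null}
# capped_run is a hypothetical wrapper; 15 and 2.00 are placeholder limits.
capped_run() {
  # The prompt in $1 is non-deterministic: Claude decides how to follow it.
  # The two flags are deterministic: Claude Code applies them regardless.
  claude -p "$1" --max-turns 15 --max-budget-usd 2.00
}
```

In `capped_run "fix the lint errors in src/auth/, keep it quick"`, "keep it quick" is a request Claude weighs, while the flags are the part it can't talk itself past.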

Most of the time, you want Claude to decide. Almost every guideline has exceptions, and current models are good at reading the code in front of them and judging whether a guideline fits the situation. With the actual code in front of it, Claude is usually better placed to make that call than a rule you wrote in advance.

The deterministic kind is for a rule you don't want left to Claude's judgment. The rule doesn't have to be dramatic. Auto mode already [blocks the dramatic things](/docs/en/permission-modes#what-the-classifier-blocks-by-default), like a production deploy or a force push over someone's work. The rules you add are usually specific to *your* project, and they can be as niche as you want:

* Never edit the generated client in `src/gen/`
* Always run the license-header script after creating a file

You could write either of these as a line in `CLAUDE.md` or in your prompt, and Claude would follow it nearly every time. But no matter how strongly you word it, whether Claude follows that line on a given turn is still Claude's call.
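The deterministic version of the license-header rule could be a small hook script. This is a minimal sketch, assuming `jq` is installed; the script name, the header text, and the `*.ts` filter are hypothetical stand-ins for your own.

```bash theme={null}
mkdir -p .claude/hooks
# add-license-header.sh is a hypothetical name.
cat > .claude/hooks/add-license-header.sh <<'EOF'
#!/usr/bin/env bash
# Placeholder header text; swap in your own.
header='// SPDX-License-Identifier: MIT'
# The hook input arrives as JSON on stdin.
f=$(jq -r '.tool_input.file_path // empty')
case "$f" in
  *.ts) ;;          # placeholder filter: only TypeScript files
  *) exit 0 ;;
esac
[ -f "$f" ] || exit 0
# Skip files that already start with the header, so reruns are harmless.
[ "$(head -n 1 "$f")" = "$header" ] && exit 0
tmp=$(mktemp)
# Write back with cat so the file keeps its permissions.
{ printf '%s\n' "$header"; cat "$f"; } > "$tmp" && cat "$tmp" > "$f"
rm -f "$tmp"
EOF
chmod +x .claude/hooks/add-license-header.sh
```

Registered as a `PostToolUse` command hook with a `Write` matcher, it runs whether or not Claude remembered the rule.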

> [!TIP]
>
> If you keep adding emphasis to a `CLAUDE.md` line and Claude still misses it, that's a sign the line belongs in a hook. The reverse holds too: if you have hooks for things that are only preferences, delete them and let Claude decide.

## Tell Claude what it can't see

> [!TIP]
>
> Only write down what Claude can't find by reading the repo, or what it would otherwise spend time rediscovering every session.

Claude starts every task by reading your code, and current models are *very* good at this. They'll find your file layout, your conventions, your test framework, and how existing components are built, usually faster than you could explain them. That means Claude already knows most of what you might be tempted to write down for it.

What it can't find is the information that was never in the repo:

* A decision your team made in a meeting
* A deploy process that lives in one person's head
* The environment variable your integration tests need

There's also information that *is* in the repo but takes a few minutes of digging to find, and Claude has to redo that digging at the start of every session.

A good test before you write anything down for Claude:

1. Could it find this by reading the code?
2. Would it actually go and look?

If both answers are yes, leave it out.

### Write a specific prompt

A specific prompt helps for the same reason: it gives Claude information it doesn't already have. If you name the file, describe the symptom, and say what "fixed" looks like up front, you usually save yourself a round of corrections later.

The same goes for a preference between two reasonable approaches: Claude can't read that from the code, so if you care which one it picks, say so up front.

| Instead of | Try |
| :- | :- |
| *"fix the login bug"* | *"users report login fails after the session times out. look at token refresh in src/auth/, write a failing test that reproduces it, then fix it"* |
| *"add a calendar widget"* | *"follow the pattern in HotDogWidget.php and build a calendar widget that lets you pick a month and page between years. no new libraries"* |

If you already have the thing Claude needs, hand it over instead of describing it:

* A file: type `@` and the path to [include the file contents](/docs/en/common-workflows#reference-files-and-directories) in your message.
* An image: paste the screenshot of the design or the error into the prompt.
* Command output: pipe it in from your shell with `cat error.log | claude -p "what's going on here"`.
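Errors often go to stderr, which a plain pipe doesn't carry. A minimal sketch that captures both streams and only asks Claude when the command fails; the helper name `explain_failure` and the 200-line cutoff are hypothetical.

```bash theme={null}
# explain_failure is a hypothetical helper; 200 lines is an arbitrary cutoff.
explain_failure() {
  # 2>&1 merges stderr into the captured output.
  if ! out=$("$@" 2>&1); then
    # Send only the tail, where the failure summary usually is.
    printf '%s\n' "$out" | tail -n 200 |
      claude -p "this command failed: $*. what's going on here"
  fi
}
```

For example, `explain_failure pnpm tsc --noEmit` stays silent when the typecheck passes.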

Phrases like `think step by step` or `be thorough` are ordinary prompt text rather than keywords. The main control for how hard Claude thinks is the [effort level](/docs/en/model-config#adjust-effort-level), which [Change the model and effort](#change-the-model-and-effort) covers. Such phrases can still nudge Claude within its effort setting, but they won't push it past that setting.

One phrase that does still help is `be ambitious`. Claude tends to read a request conservatively and build the smallest thing that satisfies it, since it can't see how much you were hoping for. When you want the fuller version, with the edge cases handled and the natural follow-on included, say so:

```text theme={null}
build the settings page from the mockup. be ambitious: empty and error states, the save flow wired up, keyboard navigation, not just the layout
```

That's telling Claude about scope, which only you know, rather than how hard to think.

And when you're exploring rather than fixing something specific, a vague prompt like `what would you improve in this file?` is completely fine. You'll correct a bit more as you go, and that's the trade-off.

### Brainstorm with Claude first

When you don't know exactly what you want yet, you don't have to work it all out before you prompt. Ask Claude to interview you instead:

```text theme={null}
I want to add rate limiting to the public API but haven't thought it through yet. Interview me until you could write the spec, then write it to SPEC.md.
```

Claude comes back with multiple-choice questions about the parts you haven't pinned down: per-user versus per-key limits, what happens to requests over the limit, what's out of scope. It keeps asking until the answers add up to a spec.

Once `SPEC.md` exists, start a fresh session to build from it, so the build begins with a clean context and a written definition of done. It's also the file you'll point the reviewer at later, in [Give Claude a check to run](#give-claude-a-check-to-run).

### Keep CLAUDE.md short

Claude Code loads [`CLAUDE.md`](/docs/en/memory) into every session, which means every line in it takes a little of Claude's attention on *every* task, whether it's relevant or not. That's why the file works best when it only holds what Claude couldn't work out from the code itself:

* How to confirm work in this repo: the exact test, typecheck, and lint commands, and how to run a single test file
* Places where the code is misleading: an old pattern that's everywhere but that new code must not copy, or a directory that looks unused but isn't
* Decisions that aren't in the repo: which error helper the team settled on, how deploys work, what needs a migration review
* Anything you've had to correct twice already

A `CLAUDE.md` that passes that test stays short:

```markdown CLAUDE.md theme={null}
# Commands
- Install: pnpm install
- Run one test file: pnpm vitest run path/to/file.test.ts
- Typecheck: pnpm tsc --noEmit

# Conventions
- Use the error helpers in src/lib/errors.ts, never throw raw strings
- src/legacy/ is still live but don't copy its patterns into new code

# Gotchas
- Integration tests need DATABASE_URL set, see .env.example
```

To confirm the file loaded, run [`/context all`](/docs/en/commands#all-commands) in a new session with [Remote Control](/docs/en/remote-control#check-connection-status) off. Look for `CLAUDE.md` in the **Memory files** list.

Notice that the typecheck line is only the command. Claude needs to know the command so it can check its own work as it goes. To have Claude Code run the typecheck itself and send Claude back to work when it fails, use a [`Stop` hook](#enforce-the-check-with-a-stop-hook).

You don't have to write the file from scratch:

* `/init` generates a starting version from your codebase. From there the work is mostly removing lines. The [memory guide](/docs/en/memory#write-effective-instructions) recommends staying under 200 lines.
* `/doctor` suggests cuts for anything Claude can [already work out from the code](/docs/en/memory#my-claude-md-is-too-large).
* `/doctor prompt-audit` flags instructions that were written for older models, point at files that no longer exist, or [contradict each other](/docs/en/memory#audit-your-instruction-files).
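The file tends to grow back after a cleanup, so a line-count check in CI or a pre-commit script can keep it in view. A minimal sketch against the 200-line guideline; the function name `check_claude_md` is hypothetical.

```bash theme={null}
# check_claude_md is a hypothetical helper; 200 is the memory guide's guideline.
check_claude_md() {
  # The arithmetic expansion strips the padding some wc versions print.
  lines=$(($(wc -l < "$1")))
  if [ "$lines" -ge 200 ]; then
    echo "$1 has $lines lines, aim for under 200" >&2
    return 1
  fi
}
```

Run it as `check_claude_md CLAUDE.md`. Since the number is a guideline, you may prefer to treat a failure as a warning.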

Put personal preferences in `CLAUDE.local.md` instead of `CLAUDE.md`, and add that file to `.gitignore` so it stays out of the repo.

If your repo already has an `AGENTS.md`, Claude [reads it](/docs/en/memory#agents-md) until you add a `CLAUDE.md` or `CLAUDE.local.md`. To have Claude read both, [import `AGENTS.md`](/docs/en/memory#share-one-file-with-other-coding-tools) into the file you add.
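A minimal sketch of adding a personal file without losing `AGENTS.md`. It assumes the `@path` import syntax from the memory guide, and the preference line is only a placeholder.

```bash theme={null}
# Create the personal file only if it doesn't exist yet.
if [ ! -e CLAUDE.local.md ]; then
  # Assumption: "@AGENTS.md" imports the file. The preference is a placeholder.
  cat > CLAUDE.local.md <<'EOF'
@AGENTS.md

# My preferences
- Keep summaries to a few lines
EOF
fi

# Ignore it once; the leading newline covers a .gitignore with no final newline.
grep -qxF 'CLAUDE.local.md' .gitignore 2>/dev/null ||
  printf '\nCLAUDE.local.md\n' >> .gitignore
```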

> [!NOTE]
>
> If Claude keeps ignoring a line that *is* in `CLAUDE.md`, adding IMPORTANT probably won't fix it. Either the file has grown long enough that the line gets lost, or the line is a rule that can't have exceptions, in which case it belongs in a [hook](#enforce-the-rules-that-cant-have-exceptions).

### Scope rules to one part of the codebase

If a rule only matters in one part of the codebase, put it in [`.claude/rules/`](/docs/en/memory#path-specific-rules) with a `paths:` filter so it only loads when Claude is actually working there. For example, this `.claude/rules/api.md` loads for TypeScript files under `src/api/`:

```markdown .claude/rules/api.md theme={null}
---
paths:
  - "src/api/**/*.ts"
---
- Validate request bodies with the zod schemas in src/api/schemas/, don't hand-roll checks
- Every new endpoint needs an entry in openapi.yaml, CI fails without it
```

### Put team procedures in skills

A more capable model knows more about engineering, but not how *your* team does a release, what your incident runbook says, or how you want API docs written. That kind of knowledge goes in a [skill](/docs/en/skills): a procedure or a piece of team knowledge saved at `.claude/skills/<name>/SKILL.md`.

Skills are also lighter on context than `CLAUDE.md` for this kind of thing. For a skill Claude can start on its own, it sees the name and description in every session, but only [reads the full file](/docs/en/skills#skill-content-lifecycle) when the task calls for it. A long release procedure sitting in a skill doesn't weigh on your unrelated bug fix the way it would in `CLAUDE.md`.

> [!NOTE]
>
> The `CLAUDE.md` rule applies to skills too: only write down what Claude can't find on its own.
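For a skill Claude starts on its own, the description is what it sees in every session, so it helps to say *when* the skill applies. A minimal sketch; the `api-docs` name, the `docs/api/` path, and the rules themselves are hypothetical team conventions.

```bash theme={null}
# api-docs, docs/api/ and the three rules are hypothetical examples.
mkdir -p .claude/skills/api-docs
cat > .claude/skills/api-docs/SKILL.md <<'EOF'
---
name: api-docs
description: How this team writes API reference pages. Use when adding or changing a public endpoint.
---
1. One page per endpoint under docs/api/, named after the route.
2. Show one request and one response, copied from a passing test.
3. List every error code the endpoint can return and what the caller should do.
EOF
```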

For a workflow with side effects, like actually cutting that release, add `disable-model-invocation: true`. Claude then [can't start the skill on its own](/docs/en/skills#control-who-invokes-a-skill), and it only runs when you type `/release` yourself. Saved as `.claude/skills/release/SKILL.md`, it could look like this:

```markdown .claude/skills/release/SKILL.md theme={null}
---
name: release
description: Cut a new release. Bumps the version, writes the changelog entry, tags it and pushes the tag so CI can publish.
disable-model-invocation: true
---
1. Make sure you're on main with a clean tree. If not, stop and ask.
2. Run `pnpm changeset version` and commit the result.
3. Summarize the PRs merged since the last tag into CHANGELOG.md, one line each, user-facing changes only.
4. Tag `v<new version>` and push the tag. CI publishes from there, never publish from your machine.
```

### Connect the tools Claude needs

Some of what Claude can't see lives in another system entirely, like your issue tracker or your error dashboard. If that system has a CLI, that's usually the easiest way in. With `gh` installed and signed in, for example, Claude will open pull requests and read review comments without any explanation from you. For a CLI it hasn't seen before, pointing it at `--help` is enough.

For systems without a CLI, there's [MCP](/docs/en/mcp). You add a server from your shell:

```bash theme={null}
claude mcp add --transport http notion https://mcp.notion.com/mcp
```

To see the server, run `/mcp` in a new session in the project where you added it. Each connected server adds its tool names and instructions to the context, so it's worth [turning off the ones you don't need](/docs/en/mcp#disable-a-server-without-removing-it) in the `/mcp` panel.

And if you work in a typed language, a [code intelligence plugin](/docs/en/plugins/code-intelligence) lets Claude jump straight to a definition instead of reading through many files to find it.

## Give Claude a check to run

Claude stops when the work looks done. If it has nothing to run that tells it whether the work actually *is* done, "looks done" is all it has to go on. In practice that makes you the test suite, and every mistake sits there until you happen to notice it.

If you give it something that comes back pass or fail, Claude can close that loop itself. It makes the change, runs the check, and if something broke it reads the output and fixes it before running the check again.

> [!TIP]
>
> Give Claude something it can run that comes back pass or fail. Once it has that, it can keep going on its own and you don't have to watch.

The check can be almost anything, as long as Claude can read the result:

* A test file
* A build's exit code
* A linter
* A script that diffs output against a fixture
* A [browser screenshot](/docs/en/chrome) next to the mockup

If your repo already has one of these, the single most useful line in your `CLAUDE.md` is the command that runs it.
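If it doesn't, the fixture diff is one of the quickest to write. A minimal sketch; `scripts/check-fixture.sh` is a hypothetical name, and it assumes the command you're checking prints the same output on every run.

```bash theme={null}
mkdir -p scripts
# check-fixture.sh is a hypothetical name.
cat > scripts/check-fixture.sh <<'EOF'
#!/usr/bin/env bash
# Usage: check-fixture.sh <fixture-file> <command> [args...]
# pipefail makes a crashing command fail the check even if its output matches.
set -o pipefail
fixture=$1
shift
# On a mismatch, diff prints the differing lines for Claude to read.
if "$@" | diff -u "$fixture" -; then
  echo "PASS: output matches $fixture"
else
  echo "FAIL: command failed or output differs from $fixture"
  exit 1
fi
EOF
chmod +x scripts/check-fixture.sh
```

The exit code gives Claude the pass or fail, and the diff tells it what to fix.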

How strict you make the check is up to you. The options go from Claude deciding for itself all the way to Claude Code enforcing it:

* In the prompt: `run the auth tests after, and keep going until they pass`. Claude decides for itself when it's satisfied. This works for any task, today, with no setup.
* As a goal: [`/goal all tests in tests/auth pass and lint is clean`](/docs/en/goal) sets a condition that a separate model checks against the conversation after every turn, and Claude keeps going until it's met. You rarely need this when you're in the session yourself. It matters for long background runs, where Claude sometimes ends a turn with a progress summary while items are still open, and the goal sends it back.
* As a Stop hook: a [`Stop` hook](/docs/en/hooks#stop) runs your script whenever Claude tries to end its turn, and sends Claude back to work if the script exits with code 2. This one is enforced by Claude Code (the harness), with exceptions such as the [block limit](/docs/en/hooks#stop-input) and [structured output that matches your schema](/docs/en/hooks#stop-decision-control). There's an [example further down](#enforce-the-check-with-a-stop-hook).
* By someone who didn't write the code: in the terminal, [`/code-review`](/docs/en/code-review-local) reviews the diff in a fresh subagent that hasn't seen your conversation.

Whichever option you use, ask Claude for *evidence*: the command it ran and its output, or the screenshot. "All tests pass" on its own tells you very little, and reading the output is faster than rerunning the check yourself. For a session you weren't watching, that output is also the only evidence you have.

> [!TIP]
>
> Once Claude says it's done, you can also run [`/verify`](/docs/en/skills#run-and-verify-your-app) in the session, which has Claude build and run the app and look at the result. That catches the kind of problem that tests and typechecks miss.

### Review against your spec

If you'd rather have the review check the work against your plan than hunt for bugs in general, write the review prompt yourself:

```text theme={null}
use a subagent to review the rate limiter diff against SPEC.md, check every requirement is implemented and the listed edge cases have tests, report gaps that affect correctness and skip style
```

> [!NOTE]
>
> Don't drop the `skip style` part of that prompt. A reviewer that's asked to find problems will always find *something*. If you fix every finding, you end up with extra abstraction layers and tests for cases that can't happen.

### Enforce the check with a Stop hook

The `Stop` hook version of the typecheck rule is a few lines in `.claude/settings.json`. Exit code 2 is what blocks the stop. Whatever the command prints to stderr goes back to Claude as the reason it can't finish yet, which is why the compiler output is redirected there:

```json .claude/settings.json theme={null}
{
  "hooks": {
    "Stop": [
      {
        "hooks": [
          { "type": "command", "command": "pnpm tsc --noEmit 1>&2 || exit 2" }
        ]
      }
    ]
  }
}
```

To see it work, introduce a type error in your code, then ask Claude a question. Instead of finishing, Claude receives the compiler errors and keeps going until `tsc` passes. If the hook blocks [eight stops in a row](/docs/en/hooks#stop-input) with no tool call between them, Claude Code overrides the next block and ends the turn. To raise the cap, set [`CLAUDE_CODE_STOP_HOOK_BLOCK_CAP`](/docs/en/env-vars).
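When "done" means more than one check, a script is easier to read than a long `command` string. A minimal sketch that runs both the typecheck and the tests; `done-check.sh` and its `run` helper are hypothetical names, and it assumes the hook runs from the repo root.

```bash theme={null}
mkdir -p .claude/hooks
# done-check.sh and run() are hypothetical names.
cat > .claude/hooks/done-check.sh <<'EOF'
#!/usr/bin/env bash
failed=0
run() {
  # Send the check's output to stderr so Claude receives it as the reason.
  if ! "$@" 1>&2; then
    echo "failed: $*" >&2
    failed=1
  fi
}
run pnpm tsc --noEmit
run pnpm vitest run
# Exit code 2 blocks the stop; 0 lets the turn end.
[ "$failed" -eq 0 ] || exit 2
EOF
chmod +x .claude/hooks/done-check.sh
```

Point the hook's `command` at the script. It runs every check instead of stopping at the first failure, so Claude sees all the problems in one blocked stop.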

## Enforce the rules that can't have exceptions

> [!TIP]
>
> For a rule you don't want left to Claude's judgment, use a hook, a deny rule, or a managed setting. `CLAUDE.md` is for guidelines, and Claude is allowed to decide a guideline doesn't apply.

Take three rules you might have in `CLAUDE.md` today: `Never read .env`, `Always run the formatter after editing`, `Don't touch the migrations folder`. Claude will follow these almost every time. For the few rules where "almost" isn't good enough, move them into configuration that Claude Code (the harness) applies itself.

### Enforce steps with hooks

[Hooks](/docs/en/hooks-guide) run something of yours at fixed points in Claude's loop: before or after a tool call, when Claude tries to stop, when a session starts, and so on. That something can be:

* A shell command (the usual case)
* A POST to an HTTP endpoint
* A tool call on one of your MCP servers
* A [`prompt` or `agent` hook](/docs/en/hooks#hook-handler-fields), which lets a model decide

A `prompt` or `agent` hook asks *another model* to decide, so it isn't deterministic either. To enforce a rule, use a `command`, `http`, or `mcp_tool` hook. On events such as `PreToolUse`, add [`onFailure: "block"`](/docs/en/hooks#block-the-action-when-a-hook-fails) to that hook so a crash or timeout also stops the action. For a hook that scans commits for secrets, say, you'd rather block the commit than let it through unscanned while the scanner is down.
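A minimal sketch of such a scanner as a `PreToolUse` hook with a `Bash` matcher. The script name is hypothetical, the two `grep` patterns are a toy stand-in for a real secret scanner, and it assumes the shell command arrives in `.tool_input.command`.

```bash theme={null}
mkdir -p .claude/hooks
# scan-commit.sh is a hypothetical name.
cat > .claude/hooks/scan-commit.sh <<'EOF'
#!/usr/bin/env bash
# Assumption: the Bash tool's command is in .tool_input.command.
# Fail closed: if jq or git breaks, exit 2 and block the call.
cmd=$(jq -r '.tool_input.command // empty') || exit 2
case "$cmd" in
  *"git commit"*) ;;
  *) exit 0 ;;      # not a commit, nothing to scan
esac
staged=$(git diff --cached) || exit 2
# Toy patterns on added lines only: AWS access key IDs and private key headers.
pattern='^\+.*(AKIA[0-9A-Z]{16}|BEGIN [A-Z ]*PRIVATE KEY)'
if printf '%s\n' "$staged" | grep -Eq "$pattern"; then
  echo "possible secret in the staged changes, remove it before committing" >&2
  exit 2
fi
EOF
chmod +x .claude/hooks/scan-commit.sh
```

The `|| exit 2` guards cover failures the script can see, and `onFailure: "block"` covers the ones it can't, like a timeout. The sketch only scans what's already staged, so it misses `git commit -a` or a `git add` in the same command.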

Here's the formatter rule as a `PostToolUse` hook. Claude Code runs it after every `Edit` or `Write` call:

```json .claude/settings.json theme={null}
{
  "hooks": {
    "PostToolUse": [
      {
        "matcher": "Edit|Write",
        "hooks": [
          { "type": "command", "command": "f=$(jq -r '.tool_input.file_path') && npx prettier --write --ignore-unknown \"$f\"" }
        ]
      }
    ]
  }
}
```

To check the hook, ask Claude to use the `Edit` tool to add a badly indented line to a file that Prettier formats. The saved file comes back with the indentation fixed. The hook only fires on the [tools in its `matcher` field](/docs/en/hooks-guide#filter-hooks-with-matchers), so it doesn't run when Claude edits a file with the `Bash` tool.

The migrations rule becomes a [`PreToolUse` hook](/docs/en/hooks-guide#block-edits-to-protected-files) that exits with code 2 for paths under `migrations/`. Ask Claude to `write a hook that blocks edits to the migrations folder`, then check `/hooks`. To block edits by some shell commands too, add an [`Edit(./migrations/**)` deny rule](/docs/en/permissions#what-read-and-edit-rules-cover). Don't overdo it, though: a hook is for a rule with *zero* exceptions, and `Prefer named exports` has plenty, so that one stays in `CLAUDE.md`.
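A minimal sketch of what the migrations hook might look like, assuming `jq` is installed and an `Edit|Write` matcher; `protect-migrations.sh` is a hypothetical name, and the version Claude writes for you may differ.

```bash theme={null}
mkdir -p .claude/hooks
# protect-migrations.sh is a hypothetical name.
cat > .claude/hooks/protect-migrations.sh <<'EOF'
#!/usr/bin/env bash
# Fail closed: block the edit if the input can't be parsed.
f=$(jq -r '.tool_input.file_path // empty') || exit 2
case "$f" in
  # Match both relative and absolute paths under a migrations/ directory.
  migrations/*|*/migrations/*)
    echo "edits under migrations/ are blocked, ask the user instead" >&2
    exit 2
    ;;
esac
exit 0
EOF
chmod +x .claude/hooks/protect-migrations.sh
```

The pattern matches any directory named `migrations`, at any depth. Tighten it if only the top-level folder is off limits.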

### Limit access with permission rules and the sandbox

[Permission rules](/docs/en/permissions) decide what Claude is allowed to run, read, and fetch. `deny` rules hold in every permission mode, including auto and `bypassPermissions`, which is exactly why the `.env` rule belongs there:

```json .claude/settings.json theme={null}
{
  "permissions": {
    "allow": ["Bash(pnpm tsc --noEmit)"],
    "ask": ["Bash(git push *)"],
    "deny": ["Read(./.env)", "Read(./.env.local)", "Read(./secrets/**)"]
  }
}
```

To check the `deny` rules, ask Claude to open `.env` with the `Read` tool. Claude Code blocks the call.

Rules match tool calls, not intent, so it's worth knowing where the edges are:

* Claude Code also applies the `Read` rule to [some Bash commands](/docs/en/permissions#what-read-and-edit-rules-cover), such as `cat .env`.
* The rule doesn't apply to a script that opens the file.
* A `WebFetch` deny rule for a domain does nothing about `curl` to that same domain, unless the sandbox is on.
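The script case is easy to reproduce in a scratch directory. In this sketch `show-config.sh` and the key are hypothetical; the point is that the final command never mentions `.env`, so a `Read(./.env)` rule has nothing to match.

```bash theme={null}
# Work in a throwaway directory so no real .env is overwritten.
cd "$(mktemp -d)" || exit 1
# Hypothetical file name and placeholder value.
echo 'API_KEY=placeholder' > .env
echo 'cat .env' > show-config.sh
# The tool call is only "sh show-config.sh"; the read happens inside the script.
sh show-config.sh   # prints API_KEY=placeholder
```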

For an OS-level limit on filesystem or network access, turn on the [sandbox](/docs/en/sandboxing) with `/sandbox` in a session. It limits Claude's shell commands on macOS, Linux, and WSL2 and [picks up your `Read` deny rules and `WebFetch(domain:...)` rules](/docs/en/sandboxing#permission-rules) too. The sandbox [isn't a security boundary](/docs/en/sandboxing), so to limit what Claude Code itself can reach, run it in a [container or virtual machine](/docs/en/sandbox-environments).

By default Claude can still ask to retry a blocked command outside the sandbox, and that request goes through the normal permission flow. [Strict sandbox mode](/docs/en/sandbox-setup#turn-off-the-retry-with-strict-sandbox-mode), in the `/sandbox` **Overrides** tab, turns that retry off.

> [!WARNING]
>
> Auto mode relies on a classifier model to judge actions. It's good at that, but like any judgment call it can be wrong. You can also tune what it treats as risky, and your org can turn it off entirely, so your "never" rules belong in deny rules or hooks.

### Choose who a rule applies to

Where a rule lives decides who it applies to:

* `.claude/settings.local.json` and `~/.claude/settings.json` are yours alone. When you select **Yes, and don't ask again** for a command, Claude Code saves that rule to the local file.
* `.claude/settings.json` and the hooks in it belong to the repo. Once you commit them, they apply to everyone who works in the repo. Its deny rules apply right away. Its `allow` rules wait until each person accepts the [trust dialog](/docs/en/permissions#what-runs-before-you-trust-a-folder) for that folder, and [workspace trust](/docs/en/hooks#workspace-trust) also decides when its hooks start running on their machine.
* [Managed settings](/docs/en/managed-settings) belong to the organization. They come from the admin console, MDM, or a `managed-settings.json` file, and they're the place for a security team's policy. For their limits, see [What a developer can change](/docs/en/managed-settings#what-a-developer-can-change). If you are the person who sets them, see [Set up Claude Code for your organization](/docs/en/admin-setup).

Whatever the scope, keep the enforced set small. Every hook and deny rule will occasionally fire when it shouldn't, and someone has to maintain each one. If you ever find yourself at forty of them, most are probably preferences that Claude could have weighed on its own.
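To see how large the enforced set has grown, you can count it per file. A minimal sketch, assuming `jq` and the `permissions.deny` and `hooks` layout used on this page; `count_rules` is a hypothetical helper, and it doesn't look at managed settings.

```bash theme={null}
# count_rules is a hypothetical helper.
count_rules() {
  for f in "$@"; do
    [ -f "$f" ] || continue   # skip scopes you haven't set up
    # hooks is event -> matcher groups -> handlers, so count the innermost list.
    jq -r --arg f "$f" '
      (.permissions.deny // [] | length) as $deny
      | ([.hooks // {} | .[][] | .hooks[]] | length) as $hooks
      | "\($f): \($deny) deny rules, \($hooks) hooks"' "$f"
  done
}

count_rules ~/.claude/settings.json .claude/settings.json .claude/settings.local.json
```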

## Change a default

> [!TIP]
>
> The defaults are good enough to leave alone until a task costs more time, tokens, or interruptions than it should. When that happens, run `/usage` in the session to see where it went.

A new session already makes a handful of decisions for you:

* It starts in auto mode, for interactive terminal and VS Code sessions.
* It runs [Claude Opus at medium effort](/docs/en/model-config#default-model-setting) on most plans and providers.
* It decides whether to delegate work to subagents.
* It compacts the conversation as it grows.

Most of the time you never think about these. When a task does cost more than it should, one of these four is usually why.

### Change the permission mode

Both ends of the permission range have a cost:

* **Manual mode**: you approve most edits and commands yourself. Safe, but after the tenth prompt you start approving without reading, and nothing moves while you're away from the keyboard.
* **`bypassPermissions`**: [skips most permission prompts and safety checks](/docs/en/permission-modes#skip-all-checks-with-bypasspermissions-mode), which only makes sense in an isolated container or VM.

[Auto mode](/docs/en/permission-modes#eliminate-prompts-with-auto-mode) sits between the two, and it's what interactive terminal and VS Code sessions [start in](/docs/en/permission-modes#which-mode-a-session-starts-in). Claude works without stopping for routine approvals, and a classifier model checks actions in [a fixed order](/docs/en/permission-modes#how-the-classifier-evaluates-actions) before they run. It concentrates on [the things you'd want a person to stop](/docs/en/permission-modes#what-the-classifier-blocks-by-default):

* `curl | bash`
* Production deploys and migrations
* Force pushes over other people's work
* Sensitive data sent to external endpoints
* Actions that look driven by content Claude read rather than by you

When auto mode blocks an action, the action shows up under **Recently blocked** in `/permissions`, where you can [approve the action so Claude may retry](/docs/en/auto-mode-config#review-denials). After [three blocks in a row](/docs/en/permission-modes#when-auto-mode-falls-back) (or twenty in total), auto mode pauses and goes back to asking you.

If the sandbox is on, it still confines the [shell commands it wraps](/docs/en/sandbox-reference#what-runs-outside-the-sandbox) while you're in auto mode.

> [!NOTE]
>
> You can also say `don't push until I've reviewed` in the conversation, and the classifier [treats that as a block signal](/docs/en/permission-modes#boundaries-you-state-in-conversation). It's still a model reading the transcript, and the sentence can get lost when the conversation compacts, so anything that matters belongs in a deny rule.

The opposite problem is the classifier repeatedly stopping something that's routine in your setup. Rather than approving it manually every time, add it to `autoMode.allow` or describe your trusted infrastructure in the [auto mode configuration](/docs/en/auto-mode-config). Entries are plain English rather than patterns, and [`/auto-mode-setup`](/docs/en/auto-mode-config#generate-environment-entries) can draft the `environment` part for you from your project and recent sessions:

```json ~/.claude/settings.json theme={null}
{
  "autoMode": {
    "environment": [
      "$defaults",
      "Source control: github.com/example-org and every repo under it",
      "Trusted internal domains: *.internal.example.com"
    ],
    "allow": [
      "$defaults",
      "Deploying to the staging namespace is fine, it's isolated from production and resets nightly"
    ]
  }
}
```

> [!WARNING]
>
> Keep `"$defaults"` in every list you set, because without it your entries [can replace](/docs/en/auto-mode-config#override-the-block-and-allow-rules) that list's built-in rules instead of adding to them.
>
> The `autoMode` block also has to live in `~/.claude/settings.json` rather than the project, because the classifier ignores `autoMode` in project settings.
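A missing `"$defaults"` is easy to overlook after a hand edit. A minimal sketch that prints the name of any `autoMode` list without it, assuming `jq` is installed; `missing_defaults` is a hypothetical helper.

```bash theme={null}
# missing_defaults is a hypothetical helper.
missing_defaults() {
  # Single quotes keep the shell from expanding $defaults.
  jq -r '
    .autoMode // {}
    | to_entries[]
    | select(.value | type == "array")
    | select(.value | any(. == "$defaults") | not)
    | .key' "$1"
}
```

Run `missing_defaults ~/.claude/settings.json`. No output means every list you set still includes the entry.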

If you'd rather see an edit or command before it happens, press `Shift+Tab` in the session to cycle through the permission modes, Manual included, or start with `claude --permission-mode manual` from your shell. If Manual then asks too often, `/fewer-permission-prompts` scans your recent transcripts for common read-only Bash and MCP calls and adds them to an allowlist in `.claude/settings.json`.

### Change the model and effort

[Effort](/docs/en/model-config#adjust-effort-level) is the main control for how long Claude thinks. On most plans and providers, the [default Opus](/docs/en/model-config#default-model-setting) runs at `medium`, which is plenty for everyday feature work with a clear scope. Here's when you'd change it with `/effort` in the session:

* Raise it with `/effort high` or `/effort xhigh` when getting it right depends on cases that are quick to overlook. Think of a bug in code you didn't write, a flaky test, or a schema change where Claude has to find every reader of the old shape. Claude then checks more edge cases and verifies more of its work before answering, which is where the extra time and tokens go.
* Lower it with `/effort low` when you're going back and forth quickly and reviewing each result anyway: brainstorming, a first sketch, a rename across a few files. Claude gets you a starting point sooner, and since you're steering every step, the extra deliberation wouldn't have changed much besides the wait.
* Save `max` for a hard problem you want Claude to work through without you, like hunting for a security vulnerability. On ordinary tasks it tends to overthink, so the answer costs more and may be no better than `high` would have given you.
* When only the next message needs it, like one tricky question in the middle of otherwise routine work, put [`ultrathink`](/docs/en/model-config#use-ultrathink-for-one-off-deep-reasoning) in that prompt instead of changing the setting.
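
If you start sessions from a script or alias, those rules of thumb fit in a small lookup. This is only a sketch: `effort_for` and the task labels are hypothetical names, and the mapping just restates the list above:

```bash theme={null}
# Hypothetical helper: maps a made-up task label to an effort level.
effort_for() {
  case "$1" in
    brainstorm|sketch|rename) echo low ;;    # you review every step anyway
    bug|flaky-test|schema)    echo high ;;   # easy-to-miss cases matter
    security-hunt)            echo max ;;    # hard problem, Claude works alone
    *)                        echo medium ;; # everyday, clearly scoped work
  esac
}

effort_for flaky-test   # prints "high"
```

Assuming your version accepts an `--effort` flag (check `claude --help`), you could pass the result along with `claude --effort "$(effort_for bug)"`.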

For the model itself, the default Opus handles most coding well and Sonnet costs less on routine work. To use [Claude Fable 5.2](/docs/en/model-config#work-with-fable), run `/model fable`. Haiku is a good fit for subagents doing simple jobs.

### Know what subagents cost

Claude can delegate work to [subagents](/docs/en/sub-agents):

* It can send broad codebase searches to the built-in Explore agent.
* It can [fork](/docs/en/sub-agents#fork-the-current-conversation) side tasks while fork mode is on (the default).
* The subagents it starts run in the background by default, so your main conversation keeps moving.

If Claude does the work itself and you wanted a subagent, ask for one in your prompt.

Subagents pay off in these situations:

* Running independent pieces of work at the same time, so the whole task finishes sooner
* Keeping long output, like a full test run or a wide search, out of your main conversation, where it would otherwise ride along for the rest of the session
* Getting a reviewer that hasn't seen how the code was written
* Giving a task fewer tools than the main session has, like a reviewer that can read but not edit

What they cost you is mostly tokens, since every subagent sends its own requests and they count against the same usage as your main conversation. Sometimes it's time as well: a fresh subagent first has to gather context your conversation already had, so it can end up *slower* than doing the task where you are.

By default, a subagent also runs the same model (or a smaller one) on the same task. You get parallelism or a fresh pair of eyes out of it, but not a smarter answer.

To spend less on them:

* Set [`model: haiku`](/docs/en/sub-agents#choose-a-model) in a subagent's definition if its work is simple, like collecting the files that import a module or checking links in the docs. That kind of job doesn't need the bigger model, and Haiku costs a lot less per request.
* Ask for short summaries back, so twenty results don't fill your context anyway.
* Give a custom subagent in `.claude/agents/` only `tools: Read, Grep, Glob`. Now it's a reviewer that can't edit anything, and that limit is enforced by Claude Code rather than requested in a prompt.

That reviewer is one short file, `.claude/agents/reviewer.md`:

```markdown .claude/agents/reviewer.md theme={null}
---
name: reviewer
description: Reviews changed files against the spec they were built from. Use after implementing a feature, before opening the PR.
tools: Read, Grep, Glob
---
You're reviewing code you didn't write. Compare the changed files against the spec you're given,
check that every requirement is implemented and the listed edge cases have tests,
and report only the gaps that affect correctness. Skip style.
```

Ask Claude to `have the reviewer compare the rate limiter against SPEC.md` and the gaps come back into your session, where Claude can fix them.
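
The other two savings, a cheaper model and a short summary, fit the same file format. Here is a sketch that creates one such subagent. The `import-finder` name, its prompt, and the `add_import_finder` helper are all made up for illustration:

```bash theme={null}
# Hypothetical helper: writes an example low-cost subagent under the given repo root.
add_import_finder() {
  local dir="$1/.claude/agents"
  mkdir -p "$dir"
  # model: haiku keeps requests cheap, the tools line keeps the agent read-only,
  # and the prompt asks for a short reply.
  cat > "$dir/import-finder.md" <<'EOF'
---
name: import-finder
description: Lists the files that import a given module. Use before renaming or moving it.
tools: Read, Grep, Glob
model: haiku
---
Find every file that imports the module you're given.
Reply with the file paths only, one per line, and no file contents.
EOF
}
```

Run `add_import_finder .` from the repo root. Asking for paths only means the search output stays in the subagent and a short list is all that reaches your conversation.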

### Keep cost and context down

Long sessions cost more because old context keeps counting toward your usage. For example, if you fix a bug and then start an unrelated feature in the same session, Claude re-reads the conversation about the bug fix on every turn. By default on most current models, [auto-compaction](/docs/en/model-config#compaction-near-400k-on-a-1m-model) summarizes the session's history once your context nears 400K tokens, but your usage can climb a lot before then.
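
A rough model shows how quickly that adds up. It assumes every turn re-reads the whole context and that the context grows by a fixed amount per turn. The `input_tokens` helper and all the numbers are invented for illustration, and cache discounts are ignored:

```bash theme={null}
# Hypothetical model: turn k (counting from 0) reads start + k * growth tokens.
# Summed over n turns, that's n * start + growth * n * (n - 1) / 2.
input_tokens() {
  local start="$1" growth="$2" turns="$3"
  echo $(( turns * start + growth * turns * (turns - 1) / 2 ))
}

# Made-up numbers: 20 turns on the feature, each adding 3,000 tokens.
input_tokens 80000 3000 20   # bug fix still in context: prints 2170000
input_tokens 10000 3000 20   # fresh session: prints 770000
```

Under those assumptions, the 70,000 leftover tokens are read 20 times, which accounts for the whole 1,400,000 difference, and the context never gets near the point where compaction would step in.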

[`/usage`](/docs/en/costs) is the first place to look. On Pro, Max, Ultra, Team, and Enterprise it breaks your usage down by skill, subagent, plugin, and MCP server. It also flags patterns like long context or frequent [prompt cache](/docs/en/prompt-caching) misses once one of them passes 10% of your usage. From there, the usual fixes:

* `/clear` between unrelated tasks, so the next task doesn't keep paying for the previous one's history. In the terminal, `/clear oauth-migration` names the session you're leaving, so you can find it in `/resume` later.
* `/compact` with a focus, like `/compact keep the API changes and the test commands`. On a long session `/compact` is itself a big request, since it reads the whole conversation to summarize it, and it costs more once the cache has expired.
* Keep an eye on background work: a `/loop`, a goal's check after every turn, and Claude's own subagents all keep sending requests while you aren't typing.

> [!NOTE]
>
> Re-reading old context is [discounted](/docs/en/costs#why-usage-climbs-in-a-long-session) while the prompt cache is warm and full price once it expires. The cache lasts about an hour on a subscription and five minutes on an API key, cloud provider, or usage credits. Subagents get five minutes unless you change it.
>
> On the one-hour cache, Claude Code can [compact an idle session](/docs/en/settings-reference#idlecompaction) that holds about 200K tokens or more, so you continue from a summary. If you don't need the history at all, a fresh session still costs less.

## Steer the session

> [!TIP]
>
> Watch the first minute, press `Esc` the moment Claude drifts, and after two failed corrections run `/clear` and write a better prompt instead of a third correction.

No amount of configuration replaces watching the first minute and stepping in when Claude heads somewhere you didn't intend. There are only a few controls for that, and they're worth knowing by heart:

* `Esc` stops Claude's current turn and keeps everything up to that point, so you can redirect. To stop background subagents in the terminal, use their [stop shortcut](/docs/en/interactive-mode#general-controls).
* In a local terminal session, `/rewind`, or `Esc` twice on an empty prompt, opens the [rewind menu](/docs/en/checkpointing#rewind-and-summarize). There you roll the code, the conversation, or both back to an earlier prompt. That makes it low-risk to try the bolder approach first and rewind if it doesn't work out. The same menu can also summarize part of the conversation when it has gone stale.
* `/clear` starts over. If you've corrected the same thing twice and it's still wrong, a third correction mostly adds to a conversation that already contains two failed attempts for Claude to keep re-reading. `/clear` plus one new prompt that folds in what you learned works better almost every time.

> [!WARNING]
>
> Checkpoints cover the files Claude edited with its own file tools in your main conversation, so a file that only a Bash command touched [isn't restored](/docs/en/checkpointing#bash-command-changes-not-tracked). They work alongside git rather than replacing it.
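
One way to cover that gap is to commit before a step that runs a formatter, a code generator, or another command that rewrites files. A minimal sketch, where `snapshot` and `restore_file` are hypothetical helper names and you're assumed to be on a branch where a work-in-progress commit is fine:

```bash theme={null}
# Hypothetical helper: commits everything git doesn't ignore and prints the commit hash.
snapshot() {
  git add -A &&
    git commit --quiet --allow-empty -m "wip: before ${1:-claude step}" &&
    git rev-parse HEAD
}

# Hypothetical helper: puts one file back the way it was in a snapshot.
restore_file() {
  git checkout "$1" -- "$2"
}
```

Save the hash with `before=$(snapshot codegen)`, and later run `restore_file "$before" path/to/file` for anything a rewind left changed. Gitignored files aren't part of the snapshot.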

A few smaller controls help too. [`/btw`](/docs/en/interactive-mode#side-questions-with-%2Fbtw) answers a quick question without adding anything to the history. For work that spans several days, `/rename oauth-migration` in the session names it, so that [`claude --resume oauth-migration`](/docs/en/sessions#resume-by-session-id-or-name) from your shell picks it back up later. `claude --continue` resumes the most recent session.

## Let Claude run without you

> [!TIP]
>
> Before a run goes unattended, make sure it knows what done looks like, can check its own work, and can only touch what it should. Give it a cap on turns or spend, and have a person approve the result at the end.

Everything on this page matters a little more once you're not around to catch mistakes. While you're watching, Claude missing some piece of context isn't a big deal: you notice within a message or two and tell it. In a run you started before going to bed, nobody tells it, and you find out the next morning that it spent the whole night building on the wrong assumption.

Before you leave a task running on its own, it's worth going through these five questions with that specific task in mind:

1. Does it know what done looks like? A goal condition, a spec file, or a failing test it has to turn green.
2. Can it check its own work? The test suite, a `Stop` hook, some kind of review step.
3. What's it allowed to touch? Permission rules, `dontAsk`, a [container or VM](/docs/en/sandbox-environments), a worktree, the one branch it may push to.
4. What stops it? `--max-turns` or `--max-budget-usd` with [`-p`](/docs/en/headless), a [spend limit](/docs/en/costs).
5. Where does the result go, and who signs off? A PR, a comment, or a summary, and then a person approving the merge, the deploy, or anything else you can't take back.
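
Those five answers can live in one wrapper. This is a sketch under a few assumptions: `run_unattended`, `run-summary.md`, and the two caps are made-up values, `main` is your protected branch, and your check is a single shell command:

```bash theme={null}
# Hypothetical wrapper: one step per question.
run_unattended() {
  local spec="$1" check="$2"

  # 1. Done is defined by a spec file, so refuse to start without one.
  [ -f "$spec" ] || { echo "missing spec: $spec" >&2; return 2; }

  # 3. Stay off the protected branch (assumed to be main).
  if [ "$(git rev-parse --abbrev-ref HEAD)" = "main" ]; then
    echo "switch to a branch or worktree first" >&2
    return 2
  fi

  # 3 and 4. Pre-approve tools and refuse most other calls that would have prompted,
  # with example caps on turns and spend.
  # 5. The reply lands in a file for a person to read before merging.
  claude -p "Implement $spec. Run '$check' until it passes, then summarize what changed." \
    --allowedTools "Read,Edit,Write,Bash($check)" \
    --permission-mode dontAsk \
    --max-turns 40 \
    --max-budget-usd 5 > run-summary.md || return 1

  # 2. Rerun the check outside Claude. Its exit status is the wrapper's result.
  sh -c "$check"
}
```

`run_unattended SPEC.md "npm test"` succeeds only if the tests pass when the wrapper runs them itself, whatever the summary says.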

### Run Claude from a script

[`claude -p "prompt"`](/docs/en/headless) runs once and exits, which is how Claude Code ends up in CI jobs, git hooks, and shell loops.

In a script you'll almost always want a few more flags:

* [`--bare`](/docs/en/headless#start-faster-with-bare-mode) skips your hooks, skills, MCP servers, and `CLAUDE.md` files from the repo and your home directory. Set `ANTHROPIC_API_KEY`, pass an [`apiKeyHelper`](/docs/en/settings-reference#apikeyhelper) in the `--settings` file, or use your cloud provider's credentials, because bare mode doesn't use your claude.ai login.
* `--append-system-prompt`, `--mcp-config`, and `--settings` explicitly pass in what the run *does* need. Hooks you pass with `--settings` [don't run under `--bare`](/docs/en/headless#start-faster-with-bare-mode), so don't use `--bare` for a run that needs them.
* `--allowedTools` pre-approves its tools, and [`--permission-mode dontAsk`](/docs/en/permission-modes#allow-only-pre-approved-tools-with-dontask-mode) refuses most other calls that would have prompted.
* `--output-format json` gives you a single result object to parse, and `stream-json` with `--verbose` streams events as they happen.

Put together, that looks like this:

```bash theme={null}
for file in $(cat files.txt); do
  claude --bare -p "Migrate $file to the new logger API and commit. Reply OK or FAIL." \
    --allowedTools "Read,Edit,Bash(git add *),Bash(git commit *)" \
    --permission-mode dontAsk \
    --max-turns 20
done
```

A run that finishes replies `OK` or `FAIL`, as the prompt asks, and a run that hits the turn limit exits with an error instead. Try it on three files first, see what goes wrong, fix the prompt, then run the rest.
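
To see which files need another look, record one outcome per file. A minimal sketch, where `migrate_all` and the `ERROR` and `UNCLEAR` labels are made-up names, and which assumes the reply contains the word you asked for:

```bash theme={null}
# Hypothetical helper: prints "<outcome><tab><file>" for each path in a list.
migrate_all() {
  local list="$1" file reply outcome
  # The second test keeps a last line that has no trailing newline.
  while IFS= read -r file <&3 || [ -n "$file" ]; do
    [ -n "$file" ] || continue
    if reply=$(claude --bare -p "Migrate $file to the new logger API and commit. Reply OK or FAIL." \
        --allowedTools "Read,Edit,Bash(git add *),Bash(git commit *)" \
        --permission-mode dontAsk \
        --max-turns 20); then
      # Match FAIL first, so a reply containing both words counts as a failure.
      case "$reply" in
        *FAIL*) outcome=FAIL ;;
        *OK*)   outcome=OK ;;
        *)      outcome=UNCLEAR ;;
      esac
    else
      outcome=ERROR   # nonzero exit, such as hitting the turn limit
    fi
    printf '%s\t%s\n' "$outcome" "$file"
  done 3< "$list"
}
```

For the trial, run `head -n 3 files.txt > trial.txt` and then `migrate_all trial.txt`. On the full list, `migrate_all files.txt | grep -v '^OK'` leaves only the files to revisit.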

Auto mode works with `-p` too if you pass `--permission-mode auto`. In a non-interactive run, a classifier block denies that one action and Claude carries on, and repeated blocks don't pause the run the way they do in a terminal. Read [how the thresholds apply there](/docs/en/permission-modes#repeated-block-thresholds) before you rely on it.

### Start runs on a schedule or an event

Something has to start a run: you, a timer, or an event like a failed CI check or a new PR.

Inside an open session, the timer is [`/loop`](/docs/en/scheduled-tasks#run-a-prompt-repeatedly-with-%2Floop), which repeats a prompt on an interval:

```text theme={null}
/loop 15m check CI on this branch, and if it's red pull the failing job's log, fix it and push
```

Each run is another turn in the same session, so don't leave one going in a long conversation.

For anything that should happen while your laptop is closed, [`/schedule`](/docs/en/routines#create-from-the-cli) in the CLI sets up a [cloud scheduled task](/docs/en/routines) that runs on a timer. It needs a claude.ai login rather than an API key. You can add a GitHub-event trigger by asking Claude, or an API trigger at [claude.ai/code/routines](https://claude.ai/code/routines).

> [!WARNING]
>
> Before you leave a cloud scheduled task running, protect `main` with a [GitHub branch rule the task can't bypass](/docs/en/routines#repositories-and-branch-permissions). And watch the first few runs of anything new before trusting it unattended.

### Run sessions in parallel

When you have separate pieces of work going at once, give each its own checkout so the edits can't collide. [`claude -w feature-auth`](/docs/en/worktrees#start-claude-in-a-worktree) starts a session in a new worktree, and the desktop app does the same when you [turn on the **Worktree** option](/docs/en/desktop#run-a-session-in-its-own-worktree). Each Anthropic-hosted [cloud session](/docs/en/claude-code-on-the-web) gets its own checkout.

A worktree is a fresh checkout, which means gitignored files like `.env` aren't there and dependencies aren't installed. To bring the gitignored files along, list the ones you need in a [`.worktreeinclude`](/docs/en/worktrees#copy-gitignored-files-into-worktrees) at the repo root (same syntax as `.gitignore`) and Claude Code copies them into every worktree it creates:

```text .worktreeinclude theme={null}
.env
.env.local
config/dev-credentials.json
```

Keep the list to small files, since `node_modules` in there would mean a full copy per worktree. For dependencies, keep the install command in `CLAUDE.md` so Claude can run it in a new checkout.
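
Because the file uses `.gitignore` syntax, git can show you roughly what it matches before you pay for the copies. In this sketch, `preview_worktreeinclude` is a hypothetical name, and the list is an approximation that may not match Claude Code's own selection exactly:

```bash theme={null}
# Hypothetical helper: lists gitignored files matching .worktreeinclude, with sizes in bytes.
# Run it from the repo root.
preview_worktreeinclude() {
  git -c core.quotePath=false ls-files --others --ignored --exclude-from=.worktreeinclude | {
    total=0
    while IFS= read -r file; do
      # Only files that are also gitignored get copied.
      git check-ignore -q -- "$file" || continue
      size=$(( $(wc -c < "$file") ))
      total=$(( total + size ))
      printf '%10d  %s\n' "$size" "$file"
    done
    printf '%10d  total\n' "$total"
  }
}
```

The total is about what each new worktree would add on top of the checkout, so a pattern that matches too much stands out right away.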

You rarely have to clean any of this up yourself:

* When you exit an unnamed worktree session, Claude Code [can remove a worktree it created with git](/docs/en/worktrees#clean-up-worktrees) if `git status` is clean and there are no new commits. Otherwise, or if you named the session with [`-n` or `/rename`](/docs/en/sessions#name-your-sessions), Claude Code asks first.
* Subagent and background-session worktrees that get left behind [can be removed automatically](/docs/en/worktrees#clean-up-subagent-and-background-session-worktrees) once they're older than `cleanupPeriodDays` and hold no work.

> [!NOTE]
>
> A `claude -p --worktree` run exits without asking, so you clean up its worktree yourself. Remove it with `git worktree remove <path>`, and if git refuses because the worktree is locked, run `git worktree unlock <path>` first.
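
In a script, that cleanup can be sketched as one function. The `remove_worktree` name is hypothetical, and it assumes the run that used the worktree has already exited:

```bash theme={null}
# Hypothetical helper: removes a finished worktree, unless it holds uncommitted work.
remove_worktree() {
  local dir="$1"
  if [ -n "$(git -C "$dir" status --porcelain)" ]; then
    echo "$dir has uncommitted changes, leaving it in place" >&2
    return 1
  fi
  # unlock fails when the worktree isn't locked, which is fine to ignore here.
  git worktree unlock "$dir" 2>/dev/null || true
  git worktree remove "$dir"
}
```

Run it from the main checkout. Removing a worktree leaves its branch behind, so anything committed to that branch is still there.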

For one big mechanical change across many files, [`/batch migrate every handler to the v2 response helpers`](/docs/en/commands#all-commands) splits the work into 5 to 30 units and shows you the plan. Once you approve it, each unit gets its own worktree and opens a PR or reports what happened. From your shell, [`claude agents`](/docs/en/agent-view) (still a research preview) gives you one screen for your background sessions.

A second session also works as an independent reviewer. One session writes the rate limiter, and another in the same checkout reviews `@src/middleware/rateLimiter.ts` without having watched it being written. Paste the reviewer's findings into the first session, or ask the reviewer to [send them](/docs/en/cross-session-messaging).
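
The reviewer doesn't have to be interactive, since a `claude -p` run starts without the writer's conversation too. A minimal sketch, where `review_file`, the prompt, the turn cap, and `review-findings.md` are all made up for illustration:

```bash theme={null}
# Hypothetical helper: a fresh session reviews one file and saves its findings.
review_file() {
  local target="$1" out="${2:-review-findings.md}"
  [ -f "$target" ] || { echo "no such file: $target" >&2; return 2; }
  # Only read tools are pre-approved, so an edit that would have prompted is refused.
  claude -p "Read $target and review it. Report only problems that affect correctness." \
    --allowedTools "Read,Grep,Glob" \
    --permission-mode dontAsk \
    --max-turns 15 > "$out"
}
```

After `review_file src/middleware/rateLimiter.ts`, point the first session at `@review-findings.md` and ask it to fix what's listed.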

## What you can stop doing

Every one of these was good advice when it was written. Most were workarounds for something the model couldn't reliably do yet, and the models have since caught up. If a few are still habits, here's why it's safe to drop them.

| The old advice | Why it's gone |
| :- | :- |
| The context window is your main constraint, manage it aggressively | [Compaction](/docs/en/model-config#compaction-near-400k-on-a-1m-model) happens automatically, near 400K tokens on most current models, so running out is rare. `/clear` between tasks is still worth doing, because a focused context gets you better answers and costs less. |
| Add IMPORTANT or ALL CAPS to instructions Claude keeps missing | Older models sometimes needed the emphasis. Current ones follow a plainly worded line, and piling on emphasis mostly makes Claude over-apply the rule. If it's a rule that can't bend, turn it into a hook or a deny rule. If the line is getting lost in a long file, the file needs to be shorter. |
| Use subagents to protect your context window | Running out of context is rarely the problem anymore. Subagents are still great for parallel work, keeping noisy output out of your way, and independent review, but each of those costs extra tokens. |
| Delegate to a subagent for a better answer | Handing the same task to a subagent doesn't make the answer any better. A fresh reviewer does help, because it hasn't seen your reasoning, which is a different thing from delegating. |
| `think hard`, `think harder`, `be thorough` in the prompt | Effort is the control for that. Those phrases are ordinary prompt text that nudges Claude within its effort setting rather than keywords that raise it. `ultrathink` still works: it asks for deeper reasoning on that single turn without touching your effort setting. |
| Tell Claude to keep going, loop until done, don't be lazy | Current models usually continue through an agreed task without being told. Giving Claude a check to pass is different, and still worth doing. If a run does stop short, say `continue`, and for runs nobody's watching, [`/goal`](/docs/en/goal) or a [`Stop` hook](#enforce-the-check-with-a-stop-hook) can send Claude back to work. |
| Describe your architecture and file layout in `CLAUDE.md` | Claude reads the repo itself. Only write down what isn't in there. |

If any other advice on this page ever starts to feel like busywork, that's probably a sign it belongs in this table too.

## Related resources

* [How Claude Code works](/docs/en/how-claude-code-works): the loop, the tools, and what loads at startup
* [Explore the context window](/docs/en/context-window): what uses space in a session and when it loads
* [Extend Claude Code](/docs/en/features-overview): the choice between skills, hooks, MCP, subagents, and plugins
* [Choose a permission mode](/docs/en/permission-modes) and [Configure permissions](/docs/en/permissions)
* [Manage costs effectively](/docs/en/costs)
* [Run Claude Code programmatically](/docs/en/headless) and [Automate work with cloud scheduled tasks](/docs/en/routines)
* For team leads and admins: [Set up Claude Code for your organization](/docs/en/admin-setup)