# Push events into a running session with channels
Source: https://code.claude.com/docs/en/channels

Use channels to push messages, alerts, and webhooks into your Claude Code session from an MCP server. Forward CI results, chat messages, and monitoring events so Claude can react while you're away.

> [!NOTE]
>
> Channels are in [research preview](#research-preview). They require Anthropic authentication through claude.ai or a Console API key, and are not available on Amazon Bedrock, Google Cloud's Agent Platform, or Microsoft Foundry. Team and Enterprise organizations must [explicitly enable them](#enterprise-controls).
>
> To use channels, keep [feature-flag fetching](/docs/en/env-vars#features-that-need-feature-flag-fetching) on.

A channel is an MCP server that pushes events into your running Claude Code session, so Claude can react to things that happen while you're not at the terminal. Channels can be two-way: Claude reads the event and replies through the same channel, like a chat bridge. Events arrive only while the session is open, so for an always-on setup, run Claude in a background process or persistent terminal.
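
One way to get a persistent terminal is a detached `tmux` session. The following is a minimal sketch, assuming `tmux` is installed; the `keep_channel_session` helper and the `claude-channels` session name are hypothetical, not part of Claude Code.

```bash
# Hypothetical helper: keep one channel-enabled session alive inside tmux.
# Assumes tmux is installed; "claude-channels" is an arbitrary session name.
keep_channel_session() {
  local name="claude-channels"
  # Start a detached session only if one with this name isn't already running.
  if ! tmux has-session -t "$name" 2>/dev/null; then
    tmux new-session -d -s "$name" "claude --channels $1"
  fi
}
```

For example, run `keep_channel_session plugin:telegram@claude-plugins-official`, then `tmux attach -t claude-channels` when you want to return to the session.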

Unlike integrations that spawn a fresh cloud session or wait to be polled, a channel delivers each event to the session you already have open. See [how channels compare](#how-channels-compare).

You install a channel as a plugin and configure it with your own credentials. Telegram, Discord, and iMessage are included in the research preview.

When Claude replies through a channel, you see the inbound message in your terminal but not the reply text. The terminal shows the tool call and a confirmation (like "sent"), and the actual reply appears on the other platform.

If you manage a Team, Enterprise, or Console organization, see [Enable channels for your organization](#enterprise-controls). To build your own channel, see the [Channels reference](/docs/en/channels-reference).

## Supported channels

Each supported channel is a plugin that requires [Bun](https://bun.sh). For a hands-on demo of the plugin flow before connecting a real platform, try the [fakechat quickstart](#quickstart).

> [tab] Telegram
>
> View the full [Telegram plugin source](https://github.com/anthropics/claude-plugins-official/tree/main/external_plugins/telegram).
>
> **1. Create a Telegram bot**
>
> Open [BotFather](https://t.me/BotFather) in Telegram and send `/newbot`. Give it a display name and a unique username ending in `bot`. Copy the token BotFather returns.
>
> **2. Install the plugin**
>
> To install the Telegram plugin, run `claude` in your terminal, then paste this command at the Claude Code prompt:
>
> ```
> /plugin install telegram@claude-plugins-official
> ```
>
> In the panel that opens, select **Install for you (user scope)** to have the plugin in all your projects. The install is done when you see `Plugin is now active.`
>
> To fix an install error, search for its message in [Troubleshoot plugins](/docs/en/plugins/troubleshooting).
>
> **3. Configure your token**
>
> Run the configure command with the token from BotFather:
>
> ```
> /telegram:configure <token>
> ```
>
> The command saves the token to `~/.claude/channels/telegram/.env`. Alternatively, set `TELEGRAM_BOT_TOKEN` in your shell environment before launching Claude Code.
>
> **4. Restart with channels enabled**
>
> To let messages to your bot reach the session, exit Claude Code and restart with the channel flag:
>
> ```bash
> claude --channels plugin:telegram@claude-plugins-official
> ```
>
> Then, to start the plugin's [MCP server](/docs/en/mcp#plugin-provided-mcp-servers) with your token, reconnect it at the Claude Code prompt:
>
> ```
> /mcp reconnect plugin:telegram:telegram
> ```
>
> You see `Reconnected to plugin:telegram:telegram` when it starts.
>
> **5. Pair your account**
>
> Open Telegram and send any message to your bot. The bot replies with a pairing code.
>
> > [!NOTE]
> >
> > If your bot doesn't respond, make sure Claude Code is running with `--channels` from the previous step.
>
> Back in Claude Code, run:
>
> ```
> /telegram:access pair <code>
> ```
>
> Then lock down access so only your account can send direct messages:
>
> ```
> /telegram:access policy allowlist
> ```
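
If you prefer the `TELEGRAM_BOT_TOKEN` route over `/telegram:configure`, you can prompt for the token and pass it to a single launch. This is a minimal Bash sketch; `start_telegram_session` is a hypothetical helper name, and it assumes the Telegram plugin is already installed.

```bash
# Hypothetical helper: launch Claude Code with the Telegram token set for one run.
# Assumes the telegram plugin is already installed.
start_telegram_session() {
  local token
  printf 'Telegram bot token: ' >&2
  IFS= read -rs token   # -s keeps the typed token off the screen
  printf '\n' >&2
  if [ -z "$token" ]; then
    echo "No token entered" >&2
    return 1
  fi
  # The prefix assignment exports the variable to this command only.
  TELEGRAM_BOT_TOKEN="$token" claude --channels plugin:telegram@claude-plugins-official
}
```

Reading the token at a prompt keeps it out of your shell history, unlike typing it into an `export` command.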

> [tab] Discord
>
> View the full [Discord plugin source](https://github.com/anthropics/claude-plugins-official/tree/main/external_plugins/discord).
>
> **1. Create a Discord bot**
>
> Go to the [Discord Developer Portal](https://discord.com/developers/applications), click **New Application**, and name it. In the **Bot** section, create a username, then click **Reset Token** and copy the token.
>
> **2. Enable Message Content Intent**
>
> In your bot's settings, scroll to **Privileged Gateway Intents** and enable **Message Content Intent**.
>
> **3. Invite the bot to your server**
>
> Go to **OAuth2 > URL Generator**. Select the `bot` scope and enable these permissions:
>
> * View Channels
> * Send Messages
> * Send Messages in Threads
> * Create Public Threads
> * Read Message History
> * Attach Files
> * Add Reactions
>
> Open the generated URL to add the bot to your server.
>
> **4. Install the plugin**
>
> To install the Discord plugin, run `claude` in your terminal, then paste this command at the Claude Code prompt:
>
> ```
> /plugin install discord@claude-plugins-official
> ```
>
> In the panel that opens, select **Install for you (user scope)** to have the plugin in all your projects. The install is done when you see `Plugin is now active.`
>
> To fix an install error, search for its message in [Troubleshoot plugins](/docs/en/plugins/troubleshooting).
>
> **5. Configure your token**
>
> Run the configure command with the bot token you copied:
>
> ```
> /discord:configure <token>
> ```
>
> The command saves the token to `~/.claude/channels/discord/.env`. Alternatively, set `DISCORD_BOT_TOKEN` in your shell environment before launching Claude Code.
>
> **6. Restart with channels enabled**
>
> To let messages to your bot reach the session, exit Claude Code and restart with the channel flag:
>
> ```bash
> claude --channels plugin:discord@claude-plugins-official
> ```
>
> Then, to start the plugin's [MCP server](/docs/en/mcp#plugin-provided-mcp-servers) with your token, reconnect it at the Claude Code prompt:
>
> ```
> /mcp reconnect plugin:discord:discord
> ```
>
> You see `Reconnected to plugin:discord:discord` when it starts.
>
> **7. Pair your account**
>
> DM your bot on Discord. The bot replies with a pairing code.
>
> > [!NOTE]
> >
> > If your bot doesn't respond, make sure Claude Code is running with `--channels` from the previous step.
>
> Back in Claude Code, run:
>
> ```
> /discord:access pair <code>
> ```
>
> Then lock down access so only your account can send direct messages:
>
> ```
> /discord:access policy allowlist
> ```
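
The URL Generator in the Discord invite step encodes the seven permissions as a single integer bitmask. The sketch below builds an equivalent URL so you can sanity-check the generated one. The bit positions and URL shape are taken from Discord's API rather than this page, so confirm them against Discord's documentation; `discord_invite_url` and `YOUR_APPLICATION_ID` are hypothetical placeholders.

```bash
# Hypothetical helper: build a bot invite URL for the seven listed permissions.
# Assumption: bit positions and URL shape follow Discord's public API docs.
discord_invite_url() {
  local perms=0
  perms=$(( perms | (1 << 10) ))  # View Channels
  perms=$(( perms | (1 << 11) ))  # Send Messages
  perms=$(( perms | (1 << 38) ))  # Send Messages in Threads
  perms=$(( perms | (1 << 35) ))  # Create Public Threads
  perms=$(( perms | (1 << 16) ))  # Read Message History
  perms=$(( perms | (1 << 15) ))  # Attach Files
  perms=$(( perms | (1 << 6) ))   # Add Reactions
  printf 'https://discord.com/oauth2/authorize?client_id=%s&scope=bot&permissions=%s\n' "$1" "$perms"
}

# YOUR_APPLICATION_ID is a placeholder for your application's ID.
discord_invite_url YOUR_APPLICATION_ID
# prints: https://discord.com/oauth2/authorize?client_id=YOUR_APPLICATION_ID&scope=bot&permissions=309237746752
```

If the `permissions` value in your generated URL differs, recheck which boxes you selected.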

> [tab] iMessage
>
> View the full [iMessage plugin source](https://github.com/anthropics/claude-plugins-official/tree/main/external_plugins/imessage).
>
> The iMessage channel reads your Messages database directly and sends replies through AppleScript. It requires macOS and needs no bot token or external service.
>
> **1. Grant Full Disk Access**
>
> The Messages database at `~/Library/Messages/chat.db` is protected by macOS. The first time the server reads it, macOS prompts for access: click **Allow**. The prompt names whichever app launched Bun, such as Terminal, iTerm, or your IDE.
>
> If the prompt doesn't appear or you clicked **Don't Allow**, grant access manually by adding your terminal under **System Settings > Privacy & Security > Full Disk Access**. Without this access, the server exits immediately with `authorization denied`.
>
> **2. Install the plugin**
>
> To install the iMessage plugin, run `claude` in your terminal, then paste this command at the Claude Code prompt:
>
> ```
> /plugin install imessage@claude-plugins-official
> ```
>
> In the panel that opens, select **Install for you (user scope)** to have the plugin in all your projects. The install is done when you see `Plugin is now active.`
>
> To fix an install error, search for its message in [Troubleshoot plugins](/docs/en/plugins/troubleshooting).
>
> **3. Restart with channels enabled**
>
> Exit Claude Code and restart with the channel flag:
>
> ```bash
> claude --channels plugin:imessage@claude-plugins-official
> ```
>
> Then, to start the plugin's [MCP server](/docs/en/mcp#plugin-provided-mcp-servers) with Full Disk Access, reconnect it at the Claude Code prompt:
>
> ```
> /mcp reconnect plugin:imessage:imessage
> ```
>
> You see `Reconnected to plugin:imessage:imessage` when it starts.
>
> **4. Text yourself**
>
> Open Messages on any device signed into your Apple ID and send a message to yourself. It reaches Claude immediately: self-chat bypasses access control with no setup.
>
> > [!NOTE]
> >
> > The first reply Claude sends triggers a macOS Automation prompt asking if your terminal can control Messages. Click **OK**.
>
> **5. Allow other senders**
>
> By default, only your own messages pass through. To let another contact reach Claude, add their handle:
>
> ```
> /imessage:access allow +15551234567
> ```
>
> A handle is either a phone number with a leading `+` and country code, such as `+15551234567`, or an Apple ID email address such as `user@example.com`.
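
To check Full Disk Access before starting the iMessage channel, try reading the Messages database from the same terminal that launches Claude Code. This is a minimal sketch; `can_read_messages_db` is a hypothetical helper, and it assumes that a successful read from this terminal means the channel server it launches can read the file too.

```bash
# Hypothetical helper: succeed only if the Messages database can be read.
# Assumption: access from this terminal carries over to the server it launches.
can_read_messages_db() {
  local db="${1:-$HOME/Library/Messages/chat.db}"
  # Read one byte so the check exercises a real read, not just permission bits.
  head -c 1 "$db" >/dev/null 2>&1
}

if can_read_messages_db; then
  echo "chat.db is readable from this terminal"
else
  echo "chat.db is missing or blocked: check Full Disk Access"
fi
```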

## Quickstart

Fakechat is an officially supported demo channel that runs a chat UI on localhost, with nothing to authenticate and no external service to configure.

Once you install and enable fakechat, a message you type in the browser arrives in your Claude Code session, and Claude's reply appears back in the browser. After you've tested fakechat, try [Telegram](https://github.com/anthropics/claude-plugins-official/tree/main/external_plugins/telegram), [Discord](https://github.com/anthropics/claude-plugins-official/tree/main/external_plugins/discord), or [iMessage](https://github.com/anthropics/claude-plugins-official/tree/main/external_plugins/imessage).

To try the fakechat demo, you'll need:

* Claude Code [installed and authenticated](/docs/en/quickstart#step-1-install-claude-code) with a claude.ai account or a Claude Console API key
* [Bun](https://bun.sh) installed. The pre-built channel plugins are Bun scripts. Check with `bun --version`; if that fails, [install Bun](https://bun.sh/docs/installation).
* **Team, Enterprise, or managed Console org**: your admin must [enable channels](#enterprise-controls) in managed settings
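
A quick preflight can confirm that both command-line tools are on your `PATH`. This is a minimal sketch with a hypothetical `check_prereqs` helper; it doesn't verify authentication or your organization's settings.

```bash
# Hypothetical helper: report which of the given tools are on PATH.
# Does not check authentication or managed settings.
check_prereqs() {
  local missing=0 tool
  for tool in "$@"; do
    if command -v "$tool" >/dev/null 2>&1; then
      echo "found: $tool"
    else
      echo "missing: $tool"
      missing=1
    fi
  done
  return "$missing"   # nonzero if any tool was missing
}

check_prereqs claude bun || echo "Install the missing tools before continuing"
```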

**1. Install the fakechat channel plugin**

To install the fakechat plugin, run `claude` in your terminal, then paste this command at the Claude Code prompt:

```text
/plugin install fakechat@claude-plugins-official
```

In the panel that opens, select **Install for you (user scope)** to have the plugin in all your projects. The install is done when you see `Plugin is now active.`

To fix an install error, search for its message in [Troubleshoot plugins](/docs/en/plugins/troubleshooting).

**2. Restart with the channel enabled**

Exit Claude Code, then restart with `--channels` and pass the fakechat plugin you installed:

```bash
claude --channels plugin:fakechat@claude-plugins-official
```

The fakechat server starts automatically. The startup screen shows a channels notice stating that messages from `plugin:fakechat@claude-plugins-official` are injected directly into this session. If the plugin isn't installed or isn't on the approved allowlist, a warning line naming the problem appears below that notice.

> [!TIP]
>
> You can pass several plugins to `--channels`, space-separated.
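
As a sketch of the space-separated form, the hypothetical `launch_channels` helper below expands short plugin names into full `--channels` arguments. It assumes every plugin is installed and comes from `claude-plugins-official`.

```bash
# Hypothetical helper: start Claude Code with several official channel plugins.
# Assumes each named plugin is installed from claude-plugins-official.
launch_channels() {
  local specs=() name
  for name in "$@"; do
    specs+=("plugin:${name}@claude-plugins-official")
  done
  # Each array element becomes its own argument after --channels.
  claude --channels "${specs[@]}"
}
```

Running `launch_channels fakechat telegram` is equivalent to `claude --channels plugin:fakechat@claude-plugins-official plugin:telegram@claude-plugins-official`.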

**3. Push a message in**

Open the fakechat UI at [http://localhost:8787](http://localhost:8787) and type a message:

```text
what's in my working directory?
```

The message arrives in your Claude Code session. The terminal shows it as an inbound channel line like `← fakechat · web: what's in my working directory?`. The model receives it as a `<channel source="plugin:fakechat:fakechat">` event, where `source` is the plugin's scoped server name. Claude reads the event, does the work, and calls fakechat's `reply` tool. If Claude Code asks for permission to send the first reply, approve it. The answer shows up in the chat UI.
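
If the chat UI doesn't load, you can check from a second terminal whether the fakechat server is answering. This is a minimal sketch, assuming `curl` is installed and that the UI's root page returns a success status; `wait_for_fakechat` and the five-attempt limit are hypothetical choices.

```bash
# Hypothetical helper: poll the fakechat UI a few times before giving up.
# Assumes curl is installed and the root page returns a success status.
wait_for_fakechat() {
  local url="http://localhost:8787" attempt
  for attempt in 1 2 3 4 5; do
    # -f treats HTTP error statuses as failures; -s silences progress output.
    if curl -fs -o /dev/null "$url"; then
      echo "fakechat is reachable at $url"
      return 0
    fi
    sleep 1
  done
  echo "no response from $url" >&2
  return 1
}
```

If `wait_for_fakechat` reports no response, check the startup notice in your Claude Code session for a warning about the plugin.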

If Claude hits a permission prompt while you're away from the terminal, the session pauses for your answer. Channel servers that declare the [permission relay capability](/docs/en/channels-reference#relay-permission-prompts) can forward these prompts to you so you can approve or deny remotely. For unattended use, [`--dangerously-skip-permissions`](/docs/en/permission-modes#skip-all-checks-with-bypasspermissions-mode) bypasses most prompts, but only use it in environments you trust. The [actions no mode auto-approves](/docs/en/permission-modes#actions-no-mode-auto-approves) still apply.

When you run channels in non-interactive mode with `-p`, tools that need terminal input, such as multiple-choice questions and plan mode approval, are disabled so the session never stalls waiting for input.
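
A non-interactive launch might look like the sketch below. The `run_headless_with_channel` helper is hypothetical.

```bash
# Hypothetical helper: run one non-interactive prompt with a channel enabled.
run_headless_with_channel() {
  local prompt="$1" channel="$2"
  claude -p "$prompt" --channels "$channel"
}
```

For example: `run_headless_with_channel "summarize the repo" plugin:fakechat@claude-plugins-official`.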

## Security

The Telegram, Discord, and iMessage channel plugins check direct messages against a sender allowlist. Other people's direct messages reach your session only after you add those people to the list.

Telegram and Discord bootstrap the list by pairing:

1. Find your bot in Telegram or Discord and send it any message
2. The bot replies with a pairing code
3. In your Claude Code session, run `/telegram:access pair <code>` or `/discord:access pair <code>`
4. Your sender ID is added to the allowlist

iMessage works differently: texting yourself bypasses the gate automatically, and you add other contacts by handle with `/imessage:access allow`.
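
The gating rules for direct messages can be modeled as a small decision function. This is an illustrative sketch, not the plugins' actual code: `should_deliver`, its arguments, and the sample IDs are hypothetical, and it leaves out the pairing-code reply.

```bash
# Hypothetical model of the direct-message gate; not the plugins' real code.
# Usage: should_deliver <platform> <sender> <own handle> [allowlisted IDs...]
should_deliver() {
  local platform="$1" sender="$2" self="$3" allowed
  shift 3
  # iMessage self-chat bypasses the allowlist.
  if [ "$platform" = imessage ] && [ "$sender" = "$self" ]; then
    echo deliver
    return
  fi
  # Every other sender must match an allowlist entry.
  for allowed in "$@"; do
    if [ "$sender" = "$allowed" ]; then
      echo deliver
      return
    fi
  done
  echo block
}

should_deliver imessage user@example.com user@example.com   # prints: deliver
should_deliver telegram 1001 1001                           # prints: block
should_deliver telegram 1001 1001 1001                      # prints: deliver
```

The last two calls show why pairing matters on Telegram and Discord: your own account gets through only after its sender ID is on the list.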

You control which servers are enabled in each session with `--channels`. Your organization controls availability with [`channelsEnabled`](#enterprise-controls) on claude.ai Team and Enterprise plans and on Console organizations that deploy managed settings. Listing a server in `.mcp.json` isn't enough for it to push channel messages: you also have to opt it in for the session.

The allowlist also gates [permission relay](/docs/en/channels-reference#relay-permission-prompts) if the channel declares it. Anyone who can reply through the channel can approve or deny tool use in your session, so only allowlist senders you trust with that authority.

## Enterprise controls

Admins control availability through two [managed settings](/docs/en/settings) that users cannot override. The default depends on how you authenticate:

* **claude.ai Team and Enterprise**: channels are blocked until an Owner [enables them](#enable-channels-for-your-organization).
* **Anthropic Console with API key authentication**: channels are permitted by default. You only need to set `channelsEnabled` if your organization deploys managed settings.

In all cases, no channel runs until a user opts it in for the session with `--channels`.

| Setting | Purpose | When not configured |
| :- | :- | :- |
| `channelsEnabled` | Master switch. Must be `true` for any channel to deliver messages. When off, blocks all channels, including those loaded with the development flag. See [Enable channels for your organization](#enable-channels-for-your-organization). | claude.ai Team and Enterprise: channels blocked. Console: channels allowed unless your organization deploys managed settings, in which case channels are blocked until this key is set to `true` |
| `allowedChannelPlugins` | Which plugins can register once channels are enabled. Replaces the Anthropic-maintained list when set. | Anthropic default list applies |

On Pro, Max, and Ultra plans, channels are available without `channelsEnabled`, and users opt in per session with `--channels`.
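
The availability rules in this section can be summarized as one decision function. This is a sketch of the documented behavior, not Claude Code's implementation; `channels_available` and its argument values are hypothetical labels.

```bash
# Hypothetical model of the availability rules; not Claude Code's real code.
# $1: plan (pro|max|ultra|team|enterprise|console)
# $2: managed settings deployed (yes|no)
# $3: channelsEnabled (true|false|unset)
channels_available() {
  case "$1" in
    pro|max|ultra)
      echo allowed ;;
    team|enterprise)
      if [ "$3" = true ]; then echo allowed; else echo blocked; fi ;;
    console)
      # Console is open by default until managed settings are deployed.
      if [ "$2" = no ] || [ "$3" = true ]; then echo allowed; else echo blocked; fi ;;
    *)
      echo "unknown plan: $1" >&2
      return 2 ;;
  esac
}

channels_available team yes unset      # prints: blocked
channels_available console no unset    # prints: allowed
channels_available console yes unset   # prints: blocked
```

Here `allowed` only means channels can run; the user still has to pass `--channels` for each session.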

### Enable channels for your organization

To enable channels, either turn them on in [**Organization settings > Claude Code > Channels**](https://claude.ai/admin-settings/claude-code), which requires the Owner role, or set `channelsEnabled` to `true` in managed settings.

Once enabled, users in your organization can use `--channels` to opt channel servers into individual sessions. If the setting is disabled or unset, the MCP server still connects and its tools work, but channel messages won't arrive. A startup warning tells the user to have an admin enable the setting.
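
For the managed settings route, the smallest change is a single key. This sketch writes it to a temporary draft file for review; the draft is an assumption for illustration, and where you deploy the setting depends on how your organization distributes managed settings.

```bash
# Assumption: a throwaway draft file, not the real managed settings location.
draft="$(mktemp)"
cat > "$draft" <<'EOF'
{
  "channelsEnabled": true
}
EOF
echo "Draft written to $draft"
```

Merge the key into your existing managed settings rather than replacing them. With `allowedChannelPlugins` omitted, the Anthropic default list applies.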

### Restrict which channel plugins can run

By default, any plugin on the Anthropic-maintained allowlist can register as a channel. Team, Enterprise, and Console admins can replace that allowlist with their own by setting `allowedChannelPlugins` in managed settings. Use this to restrict which official plugins are allowed, approve channels from your own internal marketplace, or both.

Each entry names a plugin and the marketplace it comes from:

```json
{
  "channelsEnabled": true,
  "allowedChannelPlugins": [
    { "marketplace": "claude-plugins-official", "plugin": "telegram" },
    { "marketplace": "claude-plugins-official", "plugin": "discord" },
    { "marketplace": "acme-corp-plugins", "plugin": "internal-alerts" }
  ]
}
```

Setting `allowedChannelPlugins` to an empty array stops every channel plugin from registering through `--channels`, but `--dangerously-load-development-channels` can still bypass that block for local testing. To also block the development flag for Team, Enterprise, and Console sign-ins, leave `channelsEnabled` unset instead.
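
The empty-array case suits an organization that wants only local channel development. As a sketch, the settings could look like this; the temporary draft file is an assumption for illustration, not the managed settings location.

```bash
# Assumption: a throwaway draft file, not the real managed settings location.
# The empty allowlist leaves only the development flag able to load channels.
dev_only_draft="$(mktemp)"
cat > "$dev_only_draft" <<'EOF'
{
  "channelsEnabled": true,
  "allowedChannelPlugins": []
}
EOF
echo "Draft written to $dev_only_draft"
```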

The `allowedChannelPlugins` setting requires `channelsEnabled: true`. If a user passes a plugin to `--channels` that isn't on your list, Claude Code starts normally but the channel doesn't register. A channel on your list also fails to register if its server [negotiates MCP protocol revision 2026-07-28](/docs/en/mcp#push-messages-with-channels).
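
When a channel doesn't register, it helps to compare the `--channels` argument with your list. The two formats carry the same pair of names, as this sketch shows; `spec_to_entry` is a hypothetical helper that assumes a well-formed `plugin:<name>@<marketplace>` argument.

```bash
# Hypothetical helper: print the allowlist entry matching a --channels argument.
# Assumes the input has the form plugin:<name>@<marketplace>.
spec_to_entry() {
  local rest="${1#plugin:}"         # drop the "plugin:" prefix
  local plugin="${rest%@*}"         # text before the last @
  local marketplace="${rest##*@}"   # text after the last @
  printf '{ "marketplace": "%s", "plugin": "%s" }\n' "$marketplace" "$plugin"
}

spec_to_entry plugin:internal-alerts@acme-corp-plugins
# prints: { "marketplace": "acme-corp-plugins", "plugin": "internal-alerts" }
```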

## Research preview

Channels are a research preview feature. The `--channels` flag syntax and protocol contract may change based on feedback.

Neither `--channels` nor `--dangerously-load-development-channels` appears in `claude --help` while the feature is in preview. The flags work even though they aren't listed.

During the preview, `--channels` only accepts plugins from an Anthropic-maintained allowlist, or from your organization's allowlist if an admin has set [`allowedChannelPlugins`](#restrict-which-channel-plugins-can-run). The channel plugins in [claude-plugins-official](https://github.com/anthropics/claude-plugins-official/tree/main/external_plugins) are the default approved set. If you pass something that isn't on the effective allowlist, Claude Code starts normally but the channel doesn't register, and the startup notice tells you why.

To test a channel you're building, pass it to `--dangerously-load-development-channels` in the `plugin:<name>@<marketplace>` or `server:<name>` form. For details, see [Test during the research preview](/docs/en/channels-reference#test-during-the-research-preview).
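
A small wrapper can catch a malformed argument before launch. This is a minimal sketch; `load_dev_channel` and the channel names in the usage example are hypothetical.

```bash
# Hypothetical helper: accept only the two documented argument forms.
load_dev_channel() {
  case "$1" in
    plugin:?*@?* | server:?*)
      claude --dangerously-load-development-channels "$1" ;;
    *)
      echo "expected plugin:<name>@<marketplace> or server:<name>" >&2
      return 2 ;;
  esac
}
```

For example, `load_dev_channel server:my-channel` and `load_dev_channel plugin:my-channel@my-marketplace` both launch Claude Code, while a bare `my-channel` is rejected.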

Report issues or feedback on the [Claude Code GitHub repository](https://github.com/anthropics/claude-code/issues).

## How channels compare

Several Claude Code features connect to systems outside the terminal, each suited to a different kind of work:

| Feature | What it does | Good for |
| - | - | - |
| [Cloud sessions](/docs/en/claude-code-on-the-web) | Run tasks in a fresh cloud sandbox, cloned from GitHub | Delegating self-contained async work you check on later |
| [Claude Tag](https://claude.com/docs/claude-tag/overview) | Spawns a cloud session from an `@Claude` mention in a channel or thread | Starting tasks directly from a team conversation |
| Standard [MCP server](/docs/en/mcp) | Claude queries it during a task or [subscribes to its events](/docs/en/mcp#mcp-events) | Giving Claude on-demand access to read or query a system |
| [Remote Control](/docs/en/remote-control) | You drive your local session from claude.ai or the Claude mobile app | Steering an in-progress session while away from your desk |

By contrast, channels push messages from non-Claude sources into the local session you already have running. For example:

* **Chat bridge**: ask Claude something from your phone via Telegram, Discord, or iMessage, and the answer comes back in the same chat while the work runs on your machine against your real files.
* **[Webhook receiver](/docs/en/channels-reference#example-build-a-webhook-receiver)**: a webhook from CI, your error tracker, a deploy pipeline, or another external service arrives in the session where Claude already has your files open and remembers what you were debugging.

## Next steps

Once you have a channel running, explore these related features:

* [Build your own channel](/docs/en/channels-reference) for systems that don't have plugins yet
* [Remote Control](/docs/en/remote-control) to drive a local session from your phone instead of forwarding events into it
* [Session-scoped scheduled tasks](/docs/en/scheduled-tasks) to poll on a timer instead of reacting to pushed events