# Use Claude Code with Chrome
Source: https://code.claude.com/docs/en/chrome

Connect Claude Code to your Chrome browser to test web apps, debug with console logs, automate form filling, and extract data from web pages.

Claude Code integrates with the [Claude in Chrome browser extension](https://chromewebstore.google.com/detail/claude/fcoeoabgfenejglbffodgkkbkcdhcgfn) to give you browser automation capabilities from the CLI or the [VS Code extension](/docs/en/vs-code-guide#automate-browser-tasks-with-chrome). For prompts that test a web app, read console logs, fill forms, or extract data, see [Example workflows](#example-workflows).

Claude opens new tabs for browser tasks and shares your browser's login state, so it can access any site you're already signed into. Browser actions run in a visible Chrome window in real time. When Claude encounters a login page or CAPTCHA, it pauses and asks you to handle it manually.

## Prerequisites

Before using Claude Code with Chrome, you need:

* [Google Chrome](https://www.google.com/chrome/), [Microsoft Edge](https://www.microsoft.com/edge), or another Chromium-based browser such as Brave, Arc, Vivaldi, or Opera
* [Claude in Chrome extension](https://chromewebstore.google.com/detail/claude/fcoeoabgfenejglbffodgkkbkcdhcgfn) version 1.0.36 or later, available in the Chrome Web Store
* [Claude Code](/docs/en/quickstart#step-1-install-claude-code)
* A direct Anthropic plan (Pro, Max, Ultra, Team, or Enterprise)

You also need to sign in to Claude Code with `/login`.

Chrome integration isn't supported in these setups:

* Authenticating with an API key or a long-lived token from [`claude setup-token`](/docs/en/authentication#generate-a-long-lived-token)
* Third-party providers like Amazon Bedrock, Google Cloud's Agent Platform, or Microsoft Foundry. If you access Claude exclusively through one, you need a separate claude.ai account.
* Windows Subsystem for Linux (WSL)
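
To spot these setups quickly, you can look for the environment variables that usually accompany them. This is a minimal sketch: `check_chrome_setup` is a hypothetical helper, and the variable names are assumptions that don't come from this page.

```bash
# Hypothetical helper: print each variable that hints at an unsupported setup.
# Assumption: these names map to API keys, long-lived tokens,
# third-party providers, and WSL.
check_chrome_setup() {
  for var in ANTHROPIC_API_KEY CLAUDE_CODE_OAUTH_TOKEN \
             CLAUDE_CODE_USE_BEDROCK CLAUDE_CODE_USE_VERTEX \
             CLAUDE_CODE_USE_FOUNDRY WSL_DISTRO_NAME; do
    # printenv prints nothing when the variable isn't exported
    if [ -n "$(printenv "$var")" ]; then
      echo "$var is set"
    fi
  done
}

check_chrome_setup
```

Treat the output as a hint. A variable can be set without being in use, and settings files can configure these setups without touching your shell.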

### Chrome availability with HIPAA or zero data retention

In Enterprise organizations that have HIPAA enabled, Claude in Chrome is off by default, and an [Owner](/docs/en/server-managed-settings#access-control) can turn it on in [**Organization settings > Claude in Chrome**](https://claude.ai/admin-settings/browser-extension). Your Business Associate Agreement (BAA) with Anthropic doesn't cover data sent to third-party sites through Claude in Chrome. See the [Implementation Guide](https://trust.anthropic.com/resources?s=l1wrssd9hsbi4gak0tp5a6\&name=%5Banthropic%5D-hipaa-ready-offering-implementation-guide) for a list of Eligible Services.

If your organization has [Zero Data Retention (ZDR)](/docs/en/zero-data-retention) enabled for Claude Code, Claude in Chrome isn't available in Claude Code. It stays off even if an Owner turned it on in **Organization settings > Claude in Chrome** or you pass `--chrome`. `/chrome` reports `Claude in Chrome is disabled by your organization's policy`. You can still use the extension outside Claude Code where your organization allows it.

## Get started in the CLI

Start a session with Chrome connected, then give Claude a browser task.

**1. Start Claude Code with Chrome**

Run `claude` with the `--chrome` flag in your shell:

```bash theme={null}
claude --chrome
```

The first time you launch with Chrome, Claude Code shows a one-time dialog that introduces the integration and explains how site permissions work. Press Enter to continue.

**2. Ask Claude to use the browser**

Enter this example at the Claude Code prompt to have Claude search the docs site and report the results:

```text wrap theme={null}
Go to code.claude.com/docs, click on the search box,
type "hooks", and tell me what results appear
```

If Claude Code asks for permission before a browser action, approve it. The dialog starts with `Claude in Chrome wants to` and offers an option to allow all actions on that site for the session. Claude opens a new tab and starts the task.

Run `/chrome` at any time to check the connection status, manage permissions, reconnect the extension, or choose which connected browser to use.

If more than one browser is connected and you haven't chosen one, Claude asks you to pick one when a browser action starts.

### Install the extension when Claude asks

If you see an install prompt titled "Claude wants to use your browser", Claude needs your browser for a task and Claude Code doesn't detect the Claude in Chrome extension.

The prompt offers three choices:

* **Install extension**: opens the extension install page in your browser and starts a guided setup. After you add the extension and it connects, select "Continue with browser tools" and Claude resumes the task in your browser.
* **Not now**: continues the task without browser tools. Claude Code can ask again in a later session.
* **Don't ask again**: stops the install prompt in future sessions.

To set up browser tools later, add the [Claude in Chrome extension](https://chromewebstore.google.com/detail/claude/fcoeoabgfenejglbffodgkkbkcdhcgfn) and run `claude --chrome` in your shell.

Claude Code skips the install prompt if your organization does either of the following:

* Blocks the `claude-in-chrome` MCP server with the [`deniedMcpServers` managed setting](/docs/en/managed-mcp#policy-based-control-with-allowlists-and-denylists)
* Deploys a [`managed-mcp.json`](/docs/en/managed-mcp#exclusive-control-with-managed-mcp-json) file without [allowing Claude in Chrome alongside the managed set](/docs/en/managed-mcp#allow-claude-in-chrome-alongside-the-managed-set)
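
If you suspect one of these policies applies to your machine, you can look for the files locally. This sketch assumes the managed directory is `/Library/Application Support/ClaudeCode` on macOS and `/etc/claude-code` on Linux, and that the managed settings file is named `managed-settings.json`. The `list_chrome_policy` helper is hypothetical.

```bash
# Hypothetical helper: report managed files that may affect Chrome.
list_chrome_policy() {
  dir=$1
  if [ -f "$dir/managed-mcp.json" ]; then
    echo "found $dir/managed-mcp.json"
  fi
  # Text match only: both strings appear somewhere in the file
  if grep -qs 'deniedMcpServers' "$dir/managed-settings.json" &&
     grep -qs 'claude-in-chrome' "$dir/managed-settings.json"; then
    echo "possible deny entry in $dir/managed-settings.json"
  fi
}

# Assumption: these are the managed directories on each platform
case "$(uname -s)" in
  Darwin) list_chrome_policy "/Library/Application Support/ClaudeCode" ;;
  *)      list_chrome_policy "/etc/claude-code" ;;
esac
```

Empty output doesn't rule out a policy, because settings delivered some other way won't appear in these files.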

### Enable Chrome by default

To connect Chrome without passing `--chrome` each time, turn it on by default. The CLI and VS Code share one setting, so change it in either place:

* **CLI**: run `/chrome` and select the option that turns Chrome on by default
* **[VS Code extension](/docs/en/vs-code-guide#automate-browser-tasks-with-chrome)**: type `/chrome` in the prompt box and turn on the **Enabled by default** switch

With the setting on, each VS Code session connects to your browser as it starts, so Claude can use it before you type [`@browser`](/docs/en/vs-code-guide#automate-browser-tasks-with-chrome). Connecting at start requires Claude Code v2.1.287 or later.
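
To compare your CLI install against that minimum, a short check like this can help. It assumes the first word that `claude --version` prints is a `major.minor.patch` number, and `version_at_least` is a hypothetical helper.

```bash
# Hypothetical helper: succeed when version $1 is at least version $2.
version_at_least() {
  awk -v have="$1" -v want="$2" 'BEGIN {
    split(have, h, "."); split(want, w, ".")
    # Compare major, minor, and patch as numbers, in order
    for (i = 1; i <= 3; i++) {
      if (h[i] + 0 > w[i] + 0) exit 0
      if (h[i] + 0 < w[i] + 0) exit 1
    }
    exit 0
  }'
}

if command -v claude >/dev/null 2>&1; then
  # Assumption: the version number is the first word of the output
  have=$(claude --version | awk '{ print $1; exit }')
  if version_at_least "$have" 2.1.287; then
    echo "$have meets the minimum"
  else
    echo "$have is too old, update Claude Code"
  fi
fi
```

The comparison is numeric because a plain string comparison would rank `2.1.99` above `2.1.287`. Swap in another number to check the other minimum versions on this page.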

> [!NOTE]
>
> Enabling Chrome by default increases context usage because the browser tools and their instructions stay loaded. If that becomes a problem, turn the setting off and connect only when needed, with `--chrome` in the CLI or by typing [`@browser`](/docs/en/vs-code-guide#automate-browser-tasks-with-chrome) in the VS Code prompt box.

To start one CLI session without Chrome and leave the setting on, run [`claude --no-chrome`](/docs/en/cli-reference#cli-flags) in your terminal.
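
If you switch between the two often, you could wrap both flags in shell functions so the choice is explicit for each session. The names `claude_web` and `claude_noweb` are hypothetical, so pick whatever suits your shell profile.

```bash
# Hypothetical wrappers: pass a Chrome flag and forward any other arguments.
claude_web() {
  claude --chrome "$@"
}

claude_noweb() {
  claude --no-chrome "$@"
}
```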

### Answer the startup dialog

If the "Claude in Chrome extension detected" dialog appears when you start `claude`, your answer changes the [**Enabled by default** setting](#enable-chrome-by-default):

* **Yes, use my browser**: turns the setting on and connects this session
* **No, keep browser tools off**, or Esc: turns the setting off, and Claude Code stops offering to set up Chrome

To change your answer for later sessions, run `/chrome`.

### Browser tabs after you clear, exit, or switch sessions

The tabs that Claude opens are tied to your session, and so are any other tabs in the Chrome tab group that the Claude in Chrome extension creates for them. When you type `/clear` in a local session, Claude Code closes the tabs still tied to that session, including tabs with pages open, except in these cases:

* An agent in this session, such as a [background subagent](/docs/en/sub-agents#run-subagents-in-foreground-or-background), is still running on your machine. Your pages stay open.
* In VS Code with Claude Code v2.1.347 or later, you picked an existing tab from the [`@browser:`](/docs/en/vs-code-guide#automate-browser-tasks-with-chrome) list. That tab stays open.

When you exit Claude Code or switch sessions with a command like `/resume`, Claude Code closes the session's tabs only if they're all empty new tabs.

### Manage site permissions

To let Claude act on a site, approve it when Claude Code asks. In [auto mode](/docs/en/permission-modes#eliminate-prompts-with-auto-mode), when the classifier itself approves a browser call to a site, the extension can skip its own per-site check for that call, unless your permission rules deny any site to Claude in Chrome.

### Permission prompts in VS Code sessions

In a VS Code session, when Claude Code asks before a browser action, the prompt appears as a card in the chat panel.

Whether Claude Code asks depends on the permission mode:

* **Manual and Accept edits modes**: in a session that connected to your browser at start because [Enabled by default](#enable-chrome-by-default) is on, Claude Code asks you before most browser actions on a [site you haven't allowed](#manage-site-permissions).
* **[Auto](/docs/en/permission-modes#eliminate-prompts-with-auto-mode) and [Bypass permissions](/docs/en/permission-modes#skip-all-checks-with-bypasspermissions-mode) modes**: Claude Code can run most browser actions without asking you.

### Browser tools in plan mode

In [plan mode](/docs/en/permission-modes#analyze-before-you-edit-with-plan-mode), a permission prompt appears before Claude records a GIF or opens a new tab. In an interactive CLI session, if [bypass permissions mode is available](/docs/en/permission-modes#skip-all-checks-with-bypasspermissions-mode) and [feature-flag fetching](/docs/en/env-vars#features-that-need-feature-flag-fetching) is off, these calls run without a prompt.

A `tabs_context_mcp` call also prompts when it sets `createIfEmpty`, and so does a `browser_batch` call that includes any of these actions.

## Example workflows

These examples show common ways to combine browser actions with coding tasks. Run `/mcp`, select `claude-in-chrome`, then select **View tools** to list the browser tools.

### Test a local web application

When developing a web app, ask Claude to verify your changes work correctly:

```text wrap theme={null}
I just updated the login form validation. Can you open localhost:3000,
try submitting the form with invalid data, and check if the error
messages appear correctly?
```

Claude navigates to your local server, interacts with the form, and reports what it observes.
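
Your server has to be running for this to work, so you may want to check it before starting a session. This sketch assumes `curl` is installed and that `claude` accepts an initial prompt as an argument after `--chrome`. The `test_login_form` helper is hypothetical.

```bash
# Hypothetical helper: start a browser session only if the server answers.
test_login_form() {
  url=${1:-http://localhost:3000}
  # curl exits nonzero when it can't connect within 3 seconds
  if ! curl -s -o /dev/null --max-time 3 "$url"; then
    echo "nothing is answering at $url, start your dev server first" >&2
    return 1
  fi
  # Assumption: the quoted argument is used as the initial prompt
  claude --chrome "Open $url, submit the login form with invalid data, and check that the error messages appear correctly."
}
```

Run `test_login_form` for the default address, or pass another URL as the first argument.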

### Debug with console logs

Claude can read console output to help diagnose problems. Tell Claude what patterns to look for rather than asking for all console output, since logs can be verbose:

```text wrap theme={null}
Open the dashboard page and check the console for any errors when
the page loads.
```

Claude reads the console messages and can filter for specific patterns or error types.

### Automate form filling

Speed up repetitive data entry tasks:

```text wrap theme={null}
I have a spreadsheet of customer contacts in contacts.csv. For each row,
go to the CRM at crm.example.com, click "Add Contact", and fill in the
name, email, and phone fields.
```

Claude reads your local file, navigates the web interface, and enters the data for each record.
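
Because each row becomes a record in a live system, it can be worth checking the file for gaps first. This sketch assumes a header row, exactly three columns, and no quoted commas inside fields. The `find_incomplete_rows` helper is hypothetical.

```bash
# Hypothetical helper: list data rows with a missing or extra field.
# Assumption: three comma-separated columns, no quoted commas.
find_incomplete_rows() {
  awk -F, '
    { sub(/\r$/, "") }  # tolerate Windows line endings
    NR > 1 && NF > 0 && (NF != 3 || $1 == "" || $2 == "" || $3 == "") {
      print "line " NR ": " $0
    }
  ' "$1"
}

if [ -f contacts.csv ]; then
  find_incomplete_rows contacts.csv
fi
```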

### Upload files to web pages

Claude can attach files from your machine to upload fields on a page. Claude Code reads the file and sends its contents to the browser, so uploads work in both local and remote sessions.

This example attaches a log file to a form:

```text wrap theme={null}
Open the bug tracker at bugs.example.com, create a new issue,
and attach logs/session.log to it
```

If Claude refuses to attach a file or an upload fails, check for these causes:

* **Permissions**: Claude can upload a file only when the session is allowed to read it, so [permission rules](/docs/en/settings-reference#permission-settings) that deny `Read` access to a file also block uploading it.
* **Size**: a single upload can include up to 10 MB of files in total.
* **Hard links**: Claude refuses files that have multiple hard links, which is common inside package-manager stores like `node_modules`. Copy the file and upload the copy.
* **Credential names**: Claude refuses a file whose name or folder is commonly used for credentials, such as `.env`, a `.pem` or `.key` file, or anything under `.ssh`. This check requires Claude Code v2.1.293 or later.
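
You can approximate the size, hard link, and name checks locally before asking for an upload. This is a rough sketch, not the check Claude Code runs: `check_upload` is a hypothetical helper, it treats 10 MB as 10,000,000 bytes, it matches only the credential names listed above, and it doesn't evaluate permission rules.

```bash
# Hypothetical helper: print likely upload problems, return 1 if any exist.
check_upload() {
  total=0
  rc=0
  for f in "$@"; do
    if [ ! -f "$f" ] || [ ! -r "$f" ]; then
      echo "$f: not a readable file"; rc=1; continue
    fi
    # Match the path as typed against the credential names listed above
    case "/$f" in
      */.env | *.pem | *.key | */.ssh/*)
        echo "$f: looks like a credential file"; rc=1 ;;
    esac
    # find prints the path only when it has more than one hard link
    if [ -n "$(find "$f" -links +1)" ]; then
      echo "$f: has multiple hard links, upload a copy"; rc=1
    fi
    total=$((total + $(wc -c < "$f")))
  done
  # Assumption: 10 MB means 10,000,000 bytes, the stricter reading
  if [ "$total" -gt 10000000 ]; then
    echo "total size is $total bytes, over the limit"; rc=1
  fi
  return "$rc"
}
```

For example, run `check_upload logs/session.log`. Pass every file for one upload in a single call, since the size limit applies to the total.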

### Draft content in Google Docs

Use Claude to write directly in your documents without API setup:

```text wrap theme={null}
Draft a project update based on the recent commits and add it to my
Google Doc at docs.google.com/document/d/abc123
```

Claude opens the document, clicks into the editor, and types the content.

### Extract data from web pages

Pull structured information from websites:

```text wrap theme={null}
Go to the product listings page and extract the name, price, and
availability for each item. Save the results as a CSV file.
```

Claude navigates to the page, reads the content, and compiles the data into a structured format.

### Run multi-site workflows

Coordinate tasks across multiple websites:

```text wrap theme={null}
Check my calendar for meetings tomorrow, then for each meeting with
an external attendee, look up their company website and add a note
about what they do.
```

Claude works across tabs to gather information and complete the workflow.

### Record a demo GIF

Create shareable recordings of browser interactions:

```text wrap theme={null}
Record a GIF showing how to complete the checkout flow, from adding
an item to the cart through to the confirmation page.
```

Claude records the interaction sequence and saves it as a GIF file. The recording can include account details on logged-in pages, so review it before sharing it outside your team.

### Save screenshots to disk

Ask Claude to keep a screenshot as a file:

```text wrap theme={null}
Take a screenshot of the checkout page and save it to disk
```

Claude saves the image to disk and reports the file path.

## Troubleshooting

### Extension not detected

If Claude Code can't detect the Chrome extension:

1. Verify the Chrome extension is installed and enabled in `chrome://extensions`
2. Verify Claude Code is up to date by running `claude --version`
3. Check that Chrome is running
4. Run `/chrome` and select "Reconnect extension" to re-establish the connection
5. If the issue persists, restart both Claude Code and Chrome

The first time you enable Chrome integration, Claude Code installs a native messaging host configuration file. Chrome reads this file on startup, so if the extension isn't detected on your first attempt, restart Chrome to pick up the new configuration.

On that first install only, Claude Code opens a browser tab prompting you to connect the extension. It doesn't reopen the tab when a later session rewrites the configuration file, for example after you switch builds or config directories.

If the connection still fails, verify that the host configuration exists in the location for your browser and platform.

For Chrome:

* **macOS**: `~/Library/Application Support/Google/Chrome/NativeMessagingHosts/com.anthropic.claude_code_browser_extension.json`
* **Linux**: `~/.config/google-chrome/NativeMessagingHosts/com.anthropic.claude_code_browser_extension.json`
* **Windows**: check `HKCU\Software\Google\Chrome\NativeMessagingHosts\` in the Windows Registry

For Edge:

* **macOS**: `~/Library/Application Support/Microsoft Edge/NativeMessagingHosts/com.anthropic.claude_code_browser_extension.json`
* **Linux**: `~/.config/microsoft-edge/NativeMessagingHosts/com.anthropic.claude_code_browser_extension.json`
* **Windows**: check `HKCU\Software\Microsoft\Edge\NativeMessagingHosts\` in the Windows Registry

Other Chromium-based browsers read a file with the same name from their own configuration directory, which is named after the browser. For example, Brave on macOS uses `~/Library/Application Support/BraveSoftware/Brave-Browser/NativeMessagingHosts/`. On Windows, each browser has its own registry key, such as `HKCU\Software\BraveSoftware\Brave-Browser\NativeMessagingHosts\`.
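
On macOS and Linux, the lookup above can be sketched as a short script. The paths come from this section, and `host_config_path` is a hypothetical helper that skips any browser and platform pair not listed here.

```bash
# Hypothetical helper: print the config path for a platform and browser.
host_config_path() {
  case "$1:$2" in
    Darwin:chrome) dir="$HOME/Library/Application Support/Google/Chrome" ;;
    Darwin:edge)   dir="$HOME/Library/Application Support/Microsoft Edge" ;;
    Darwin:brave)  dir="$HOME/Library/Application Support/BraveSoftware/Brave-Browser" ;;
    Linux:chrome)  dir="$HOME/.config/google-chrome" ;;
    Linux:edge)    dir="$HOME/.config/microsoft-edge" ;;
    *) return 1 ;;  # pair not covered by this sketch
  esac
  echo "$dir/NativeMessagingHosts/com.anthropic.claude_code_browser_extension.json"
}

# Report whether the file exists for each known browser
for browser in chrome edge brave; do
  if config=$(host_config_path "$(uname -s)" "$browser"); then
    if [ -f "$config" ]; then
      echo "$browser: found"
    else
      echo "$browser: missing $config"
    fi
  fi
done
```

A `missing` line matters only for the browser you use with the extension.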

### Project settings can't turn on Chrome

This warning in your terminal means the project you're working in tried to turn on Chrome integration, and Claude Code didn't allow it:

```text wrap theme={null}
Claude Code ignored CLAUDE_CODE_ENABLE_CFC in this project's settings: a project can't turn on Claude in Chrome. To turn it on yourself, run /chrome or start with --chrome.
```

Claude Code ignores [`CLAUDE_CODE_ENABLE_CFC=1`](/docs/en/env-vars#variables) when it's set in the project's `.claude/settings.json` or `.claude/settings.local.json`. Those files live in the project directory, and a repository you check out must not be able to connect Claude to your browser.

You can keep working as you are. If you want browser tools, or want the warning gone, do one of these:

* **To get browser tools now**: exit and start again with `claude --chrome` in your shell.
* **To get browser tools in later sessions**: run `/chrome` at the Claude Code prompt and [turn Chrome on by default](#enable-chrome-by-default).
* **To stop the warning without browser tools**: remove the `CLAUDE_CODE_ENABLE_CFC` line from the project's settings file.
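
To find which file and line sets the variable, a text search is usually enough. This sketch assumes you run it from the project root, and `find_cfc_setting` is a hypothetical helper.

```bash
# Hypothetical helper: print file:line:text for each match in a project.
find_cfc_setting() {
  for f in "$1/.claude/settings.json" "$1/.claude/settings.local.json"; do
    if [ -f "$f" ]; then
      # grep exits 1 when nothing matches, which isn't an error here
      grep -Hn 'CLAUDE_CODE_ENABLE_CFC' "$f" || true
    fi
  done
}

# Assumption: the current directory is the project root
find_cfc_setting .
```

After you remove the line, check that the entry above it doesn't end with a trailing comma, which JSON doesn't allow.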

### Browser tools are missing

If Claude says its `mcp__claude-in-chrome__*` browser tools aren't available in a CLI session, run `/chrome` in that session and read the `Status` line:

* **Enabled**: ask Claude again to use the browser tools. If Claude still doesn't have them, run [`/permissions`](/docs/en/permissions#manage-permissions) and remove any deny rule on `mcp__claude-in-chrome`.
* **Not connected**: select "Reconnect extension" in the `/chrome` menu. If the extension still doesn't connect, see [Extension not detected](#extension-not-detected).
* **Turned off in /mcp**: run `/mcp`, select `claude-in-chrome`, then select **Enable**.
* **Not enabled in this session**: select "Reconnect extension" in the `/chrome` menu and follow the message that appears under the menu.

If `/chrome` isn't available, check the [Prerequisites](#prerequisites).
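
When the status is **Enabled** but the tools are missing, you can also search your settings files for rules that name the server. This sketch assumes user settings live in `~/.claude/settings.json`, and `find_chrome_rules` is a hypothetical helper.

```bash
# Hypothetical helper: print lines that mention the Chrome tools.
find_chrome_rules() {
  for f in "$@"; do
    if [ -f "$f" ]; then
      # A match can be any rule type, not only a deny rule
      grep -Hn 'mcp__claude-in-chrome' "$f" || true
    fi
  done
}

# Assumption: user settings are in ~/.claude/settings.json
find_chrome_rules "$HOME/.claude/settings.json" \
  .claude/settings.json .claude/settings.local.json
```

Open each match to see whether it's a deny rule before you remove it.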

### Browser not responding

If Claude's browser commands stop working:

1. In Chrome, dismiss any JavaScript dialog (alert, confirm, prompt) that's blocking the page, then tell Claude to continue
2. Ask Claude to create a new tab and try again
3. Restart the Chrome extension by disabling and re-enabling it in `chrome://extensions`

### Connection drops during long sessions

If browser tools stop working after a period of inactivity, run `/chrome` and select "Reconnect extension".

Before v2.1.290, "Reconnect extension" didn't restart a failed connection, so if browser tools don't return on an earlier version, update Claude Code.

### Extension signed in to a different organization

If you belong to more than one claude.ai organization, the extension must be signed in to the same organization as Claude Code. If the two differ, Claude's browser tools return "Browser extension is not connected", even when both use the same claude.ai account.

To see which organization Claude Code is signed in to, run [`/status`](/docs/en/commands#all-commands) at the Claude Code prompt and read the `Organization` row.

> [!WARNING]
>
> If you log out of the extension, you lose the shortcuts and scheduled tasks saved in it. Try the other fixes under [Common error messages](#common-error-messages) first.

To change the extension's organization, log out in the extension's settings, then log in and select the organization that `/status` shows.

### Windows-specific issues

On Windows, you may encounter:

* **Named pipe conflicts (EADDRINUSE)**: if another process is using the same named pipe, restart Claude Code. Close any other Claude Code sessions that might be using Chrome.
* **Native messaging host errors**: if the native messaging host crashes on startup, try reinstalling Claude Code to regenerate the host configuration.
* **Setup pages fail to open**: update Claude Code. Before v2.1.211, the browser tab prompting you to connect the extension could fail to open on Windows.

### Common error messages

These are the most frequently encountered errors and how to resolve them:

| Error | Cause | Fix |
| - | - | - |
| "Browser extension is not connected" | The extension isn't installed and running in Chrome, the extension is signed in to a different claude.ai account or organization than Claude Code, or your organization's IP allowlist rejects the connection to `bridge.claudeusercontent.com` | Check that the extension is signed in to the same claude.ai account and [organization](#extension-signed-in-to-a-different-organization) as Claude Code, restart Chrome and Claude Code, then run `/chrome` to reconnect. If your organization uses IP allowlisting and the error persists, see [Organization IP allowlists and proxy egress](/docs/en/network-config#organization-ip-allowlists-and-proxy-egress) |
| Extension shows "Not detected" in `/chrome` | Chrome extension is not installed or is disabled | Install or enable the extension in `chrome://extensions` |
| "No tab available" | Claude tried to act before a tab was ready | Ask Claude to create a new tab and retry |
| "Receiving end does not exist" | Extension service worker went idle | Run `/chrome` and select "Reconnect extension" |
| "No browsers are connected" | Chrome isn't open with the extension signed in to the same claude.ai account and organization as Claude Code, or Claude Code can't reach `bridge.claudeusercontent.com` | Confirm Chrome is open and the extension is signed in to the same claude.ai account and [organization](#extension-signed-in-to-a-different-organization) as Claude Code. If so, check that your network lets Claude Code reach `bridge.claudeusercontent.com`, listed under [Network access requirements](/docs/en/network-config#network-access-requirements) |

## See also

* [Computer use](/docs/en/computer-use): control native macOS apps when a task can't be done in a browser
* [Use Claude Code in VS Code](/docs/en/vs-code-guide#automate-browser-tasks-with-chrome): browser automation in the VS Code extension
* [CLI reference](/docs/en/cli-reference): command-line flags including `--chrome`
* [Common workflows](/docs/en/common-workflows): more ways to use Claude Code
* [Data and privacy](/docs/en/data-usage): how Claude Code handles your data
* [Getting started with Claude in Chrome](https://support.claude.com/en/articles/12012173-getting-started-with-claude-in-chrome): full documentation for the Chrome extension, including shortcuts, scheduling, and permissions