# Use Claude Code in the cloud
Source: https://code.claude.com/docs/en/claude-code-on-the-web

Run Claude Code sessions in the cloud from your browser, phone, Desktop app, or terminal, move them with `--cloud` and `--teleport`, and auto-fix pull requests.

> [!NOTE]
>
> Cloud sessions are available on Pro, Max, Ultra, and Team plans, and for Enterprise users with [a seat that includes Claude Code](https://support.claude.com/en/articles/11845131-use-claude-code-with-your-team-or-enterprise-plan). If [custom roles](https://support.claude.com/en/articles/13930452) govern your access, you also need a role with the cloud sessions permission to start sessions on Anthropic's infrastructure from the browser, apps, or terminal. Ask an Owner to add it to one of your roles at [**Organization settings > Roles**](https://claude.ai/admin-settings/roles).

A cloud session is a Claude Code session that runs on cloud infrastructure. It runs on infrastructure Anthropic manages by default, or on your organization's [self-hosted environment](/docs/en/self-hosted-environments) when the session is routed there.

The session keeps running after you close your laptop, and you can check on it or steer it from any device. It counts toward your plan's usage limits alongside the rest of your Claude and Claude Code usage, and there's no separate charge for the cloud VM.

To let cloud sessions clone your code from GitHub and push branches, connect GitHub with one of the [GitHub connection methods](#github-authentication-options). If your repository is on GitLab, Bitbucket, or another host, see [Platform restrictions](#limitations) for what works.

You can start a cloud session from any of these surfaces:

* **Browser**: [claude.ai/code](https://claude.ai/code), also called Claude Code on the web
* **Mobile**: the **Code** tab in the [Claude app](/docs/en/mobile)
* **Desktop app**: select an environment under **Cloud** in the environment selector when you [start a session](/docs/en/desktop#run-long-running-tasks-in-the-cloud)
* **Terminal**: [`claude --cloud`](#from-terminal-to-cloud)
* **Cloud scheduled tasks**: [scheduled and triggered runs](/docs/en/routines) each run as a cloud session

Once you're set up, use this page to move work between your terminal and the cloud, manage and share sessions, turn on auto-fix for pull requests, and troubleshoot.

> [!NOTE]
>
> These cases are covered on other pages:
>
> * **Starting your first cloud session**: [Get started with cloud sessions](/docs/en/web-quickstart) connects GitHub and walks through a task in the browser
> * **Many cloud sessions for one body of work**: a [project](/docs/en/claude-projects) has Claude start and keep track of them for you
> * **Steering a local session from another device**: sessions in your terminal, IDE, or the Desktop app with **Local** selected run on your machine, and [Remote Control](/docs/en/remote-control) lets you reach them from your phone or browser

## Cloud environments

Every cloud session runs in a [cloud environment](/docs/en/cloud-environments), the saved configuration that controls network access, environment variables, and setup scripts.

* **Your first environment**: if you don't have one yet, onboarding can set up a **Default** environment with [**Limited** network access](/docs/en/cloud-environments#access-levels). See [The Default environment](/docs/en/cloud-environments#the-default-environment) for when it does
* **Which environment a session uses**: see [The Default environment](/docs/en/cloud-environments#the-default-environment) for how sessions choose an environment when you have more than one
* **Change what sessions can reach or run at startup**: see [Configure cloud environments](/docs/en/cloud-environments)
* **What's installed without any configuration**: see [Installed tools](/docs/en/cloud-environments#installed-tools)

## GitHub authentication options

Cloud sessions need access to your GitHub repositories to clone code and push branches. You can grant access in two ways:

| Method | How you connect | Repositories sessions can reach | Best for |
| :- | :- | :- | :- |
| **GitHub App** | Authorize the Claude GitHub App during [web onboarding](/docs/en/web-quickstart) | Any public repository, and private repositories that the Claude GitHub App is installed on | Browser onboarding; teams that want [Auto-fix](#auto-fix-pull-requests) |
| **`/web-setup`** | Run `/web-setup` in your terminal to send your local `gh` CLI token to your Claude account | Any repository your `gh` token can access, whether or not the Claude GitHub App is installed | Individual developers who already use `gh` |

These features depend on the Claude GitHub App being installed on the repository:

* **Auto-fix**: installing the Claude GitHub App on a repository also enables [Auto-fix](#auto-fix-pull-requests) for pull requests in it
* **Projects**: threads in a [project](/docs/en/claude-projects) need the Claude GitHub App installed on each repository they clone, whichever method you connected with. See [Set up GitHub access](/docs/en/claude-projects#set-up-github-access)

In Anthropic-hosted environments, your GitHub credentials stay encrypted on Anthropic's servers and never enter a session's VM. GitHub operations from the VM go through the [GitHub proxy](/docs/en/cloud-environments#github-proxy), which attaches the credential on the server side.

See [Connect from your terminal](/docs/en/web-quickstart#connect-from-your-terminal) for the `/web-setup` walkthrough, including what `/web-setup` stores and how to remove it.
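
Because `/web-setup` gives sessions the same reach as your `gh` token, you can check that reach before you run it. This is a minimal sketch, assuming the `gh` CLI is installed; `check_gh_access` is a hypothetical helper, not a Claude Code command.

```bash theme={null}
# check_gh_access is a hypothetical helper, not a Claude Code command.
# Usage: check_gh_access <owner>/<repo>
check_gh_access() {
  local perm

  # /web-setup sends the local gh token, so gh must be signed in first.
  if ! gh auth status >/dev/null 2>&1; then
    echo "gh is not signed in; run gh auth login" >&2
    return 1
  fi

  # Ask GitHub for your account's permission level on the repository.
  perm=$(gh repo view "$1" --json viewerPermission --jq .viewerPermission) || return 1

  case "$perm" in
    ADMIN | MAINTAIN | WRITE) echo "can clone and push ($perm)" ;;
    *) echo "can clone, but pushes will likely fail ($perm)" ;;
  esac
}
```

The check reports your account's role on the repository, so a token with narrow scopes can still have less access than it shows.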

> [!NOTE]
>
> Organizations with [Zero Data Retention](/docs/en/zero-data-retention) enabled can't use `/web-setup` or other cloud session features. Organizations that use [customer-managed encryption keys](https://platform.claude.com/docs/en/manage-claude/cmek) (CMEK) can't start cloud sessions either.
>
> If your organization has the [HIPAA configuration](/docs/en/hipaa-setup) applied, you can't use `/web-setup`. An Owner can turn on cloud sessions once the [unified HIPAA configuration](/docs/en/hipaa-setup#cloud-sessions-and-remote-control-under-the-hipaa-configuration) is applied. Ask an Owner whether that configuration is applied and whether cloud sessions are on.

### Quick setup for Team and Enterprise

Quick setup is an organization setting that removes steps from members' GitHub and environment setup. On Team and Enterprise plans it's off by default.

Here's what changes for members when it's on:

* **`/web-setup`**: members can connect GitHub with `/web-setup`. While the setting is off, the command is hidden
* **GitHub App prompt**: browser onboarding skips the Claude GitHub App install prompt
* **First environment**: browser onboarding creates the [**Default** environment](/docs/en/cloud-environments#the-default-environment) for members instead of showing the environment form

An [Owner](/docs/en/server-managed-settings#access-control) turns it on with the **Quick setup** toggle at [**Organization settings > Claude Code**](https://claude.ai/admin-settings/claude-code).

## Move tasks between terminal and cloud

These workflows require the [Claude Code CLI](/docs/en/quickstart) signed in to the same claude.ai account. You can start new cloud sessions from your terminal, or pull cloud sessions into your terminal to continue locally. Cloud sessions persist even if you close your laptop, and you can monitor them from anywhere, including the Claude mobile app.

> [!NOTE]
>
> From the CLI, session handoff is one-way: you can pull cloud sessions into your terminal with `--teleport`, but you can't push an existing terminal session to the cloud. The `--cloud` flag with a task description creates a new cloud session for your current repository. With `-p` and a session ID or claude.ai/code URL, `--cloud` instead [queues a message into that existing session](/docs/en/claude-code-on-the-web#send-follow-ups-from-the-cli).
>
> To send a local session from the Code tab of the [Desktop app](/docs/en/desktop#continue-in-another-surface) to the cloud, select **Continue in cloud** in the session menu.

### Start a cloud session from your terminal

Start a cloud session from the command line with the `--cloud` flag:

```bash theme={null}
claude --cloud "Fix the authentication bug in src/auth/login.ts"
```

This creates a new cloud session on claude.ai. The cloud VM clones your current directory's GitHub remote at your current branch, so push first if you have local commits. See [Send local repositories without GitHub](#send-local-repositories-without-github) for cases where Claude Code uploads your local repository. If the terminal prints `Branch <name> is not on GitHub`, see [Branch is not on GitHub](#branch-is-not-on-github).
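
To avoid starting a session from stale code, you can check for unpushed commits first. This is a minimal sketch, assuming your branch tracks a same-named branch on a GitHub remote called `origin`; `cloud_if_pushed` is a hypothetical wrapper.

```bash theme={null}
# cloud_if_pushed is a hypothetical wrapper, not a Claude Code command.
# Assumes the upstream is the same-named branch on a remote called origin.
# Usage: cloud_if_pushed "<task description>"
cloud_if_pushed() {
  local ahead

  # rev-list fails when the current branch has no upstream.
  if ! ahead=$(git rev-list --count '@{upstream}..HEAD' 2>/dev/null); then
    echo "No upstream branch; run: git push -u origin HEAD" >&2
    return 1
  fi

  # Commits ahead of the upstream would be missing from the cloud clone.
  if [ "$ahead" -gt 0 ]; then
    echo "$ahead unpushed commit(s); run git push first" >&2
    return 1
  fi

  claude --cloud "$1"
}
```

The wrapper stops instead of pushing for you, so you decide what reaches the remote.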

`--cloud` works with a single repository at a time. The task runs in the cloud while you continue working locally.

Open the session on claude.ai or the Claude mobile app to check progress or interact directly.

If Claude asks a question and the session sits idle, you can still answer when you come back, up to [environment expiry](#environment-expired), and the session continues from your answer.

#### Tips for cloud tasks

**Plan locally, execute in the cloud**: for complex tasks, start Claude in plan mode to collaborate on the approach, then send work to the cloud:

```bash theme={null}
claude --permission-mode plan
```

In plan mode, Claude reads files, runs commands to explore, and proposes a plan before starting the work. Once you're satisfied, save the plan to the repo, commit, and push so the cloud VM can clone it.
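
One way to commit and push the saved plan, assuming your GitHub remote is named `origin`. The `publish_plan` helper and its commit message are hypothetical.

```bash theme={null}
# publish_plan is a hypothetical helper; origin is an assumed remote name.
# Usage: publish_plan docs/migration-plan.md
publish_plan() {
  # Commit only the plan file, then push the current branch.
  # Each step runs only if the previous one succeeded.
  git add -- "$1" &&
    git commit -m "Add plan for cloud session" -- "$1" &&
    git push -u origin HEAD
}
```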

Then start a cloud session for autonomous execution:

```bash theme={null}
claude --cloud "Execute the migration plan in docs/migration-plan.md"
```

**Run tasks in parallel**: each `--cloud` command creates its own cloud session that runs independently:

```bash theme={null}
claude --cloud "Fix the flaky test in auth.spec.ts"
claude --cloud "Update the API documentation"
claude --cloud "Refactor the logger to use structured output"
```

When a session completes, you can create a PR from claude.ai/code or [teleport](#from-cloud-to-terminal) the session to your terminal to continue working.

#### Send local repositories without GitHub

When you run `claude --cloud` with [feature-flag fetching](/docs/en/env-vars#features-that-need-feature-flag-fetching) on, Claude Code can bundle your local repository and upload it for the cloud session. For example, it uploads a repository that has no git remote, or a github.com repository without the Claude GitHub App, even if you connected GitHub with `/web-setup`.

> [!NOTE]
>
> With the [HIPAA configuration](/docs/en/hipaa-setup) applied, Claude Code refuses to upload a local repository.

For a full clone, the bundle includes your repository history across all branches, plus uncommitted changes to tracked files.

What happens to uncommitted changes in sensitive files depends on your platform:

* **macOS, Linux, and WSL**: the upload excludes uncommitted changes to some credential and key files, such as `.env`, `*.tfvars`, `id_rsa`, and `*.pem` files. It also excludes uncommitted changes to files that a git filter such as Git LFS manages. A `Left on this machine:` notice names the excluded files, and the session starts with the committed version of each, or without the file if none is committed.
* **Native Windows**: uncommitted changes to tracked files upload as they are, including credential and key files.

To keep an uncommitted edit out of the upload, stash the edited file before you start the cloud session.
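
The following sketch stashes one file and starts the session. The edit stays in the stash until you run `git stash pop`; `cloud_without_edit` is a hypothetical helper.

```bash theme={null}
# cloud_without_edit is a hypothetical helper, not a Claude Code command.
# Usage: cloud_without_edit <file> "<task description>"
cloud_without_edit() {
  local file="$1" task="$2"

  # With no edit to hide, skip stashing.
  if git diff --quiet HEAD -- "$file"; then
    claude --cloud "$task"
    return
  fi

  # Stash only this file; other uncommitted changes stay in the working tree.
  git stash push --message "kept out of cloud upload" -- "$file" || return 1
  claude --cloud "$task"
}
```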

To upload a bundle even when Claude Code would otherwise clone from the remote, set `CCR_FORCE_BUNDLE=1`:

```bash theme={null}
CCR_FORCE_BUNDLE=1 claude --cloud "Run the test suite and fix any failures"
```

Bundled repositories must meet these limits:

* The directory must be a git repository with at least one commit
* The bundled repository must be under 100 MB. Larger repositories fall back to bundling only the current branch, then to a single squashed snapshot of the working tree, and fail if the snapshot is still too large
* Untracked files are not included; run `git add` on files you want the cloud session to see
* On macOS, Linux, and WSL, Claude Code refuses the upload when it can't follow a git setting that affects which attribute rules apply to your files, such as `core.attributesFile` set in an included config file. The [refusal message](/docs/en/errors#the-repository-upload-cant-follow-a-git-setting) names the setting and the fix
* Sessions created from a bundle can push back to a GitHub remote only when your [GitHub connection](#github-authentication-options) has push access to that repository
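
You can check the commit, size, and untracked-file limits before you upload. This is a rough sketch: `bundle_preflight` is a hypothetical helper, and it uses `git bundle` as a stand-in for the upload's size.

```bash theme={null}
# bundle_preflight is a hypothetical helper, not a Claude Code command.
bundle_preflight() {
  local tmp bytes

  # The directory must be a git repository with at least one commit.
  if ! git rev-parse --verify --quiet HEAD >/dev/null 2>&1; then
    echo "not a git repository with a commit" >&2
    return 1
  fi

  # List untracked files that are not ignored; the upload leaves these out.
  git ls-files --others --exclude-standard | sed 's/^/untracked, not uploaded: /'

  # Measure a git bundle of all local branches.
  tmp=$(mktemp) || return 1
  if ! git bundle create "$tmp" --branches >/dev/null 2>&1; then
    rm -f "$tmp"
    return 1
  fi
  bytes=$(($(wc -c <"$tmp")))
  rm -f "$tmp"

  echo "full history: $bytes bytes; compare with the 100 MB limit"
}
```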

On macOS, Linux, and WSL, the upload also needs git 2.31 or later and a checkout layout it supports. When a checkout doesn't meet those requirements, Claude Code doesn't start the session. It prints an error that contains `Not uploading this working tree:`, names the cause, and says what to change. These are the common causes:

* **Older git**: the installed git is older than 2.31. Update git, then retry.
* **A checkout layout the upload doesn't support**: you started inside a submodule, in a clone made with `git clone --separate-git-dir`, `--shared`, or `--reference`, in a checkout with `core.worktree` set, or in a repository that keeps its refs in the reftable format. Start from the main checkout of a clone made with a plain `git clone` instead.
* **A linked worktree with a sparse checkout**: `git sparse-checkout` writes settings to the worktree's own `config.worktree` file, which the upload doesn't accept. A worktree with those settings isn't uploaded, including one Claude Code created with [`worktree.sparsePaths`](/docs/en/settings-reference#worktree-sparsepaths). Start from the repository's main checkout instead.
* **Git configuration kept inside the working tree**: your git configuration includes a file that sits inside the checkout, for example an `include.path` entry that points into the repository. Move that file outside the working tree or remove the include, then retry.
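
Most of these causes leave a trace you can detect with git. The sketch below is an approximation, not the check Claude Code runs: `upload_layout_warnings` is a hypothetical helper, and it doesn't inspect `include.path` entries.

```bash theme={null}
# upload_layout_warnings is a hypothetical helper that approximates the
# causes above. It prints one line per likely problem, or nothing.
upload_layout_warnings() {
  local version major minor gitdir common

  # "git version 2.43.0" -> major 2, minor 43
  version=$(git version | awk '{print $3}')
  major=${version%%.*}
  minor=${version#*.}
  minor=${minor%%.*}
  if [ "$major" -lt 2 ] || { [ "$major" -eq 2 ] && [ "$minor" -lt 31 ]; }; then
    echo "git $version is older than 2.31"
    return 0
  fi

  # These two paths differ only in a linked worktree.
  gitdir=$(git rev-parse --path-format=absolute --git-dir) || return 1
  common=$(git rev-parse --path-format=absolute --git-common-dir) || return 1

  if [ -n "$(git rev-parse --show-superproject-working-tree)" ]; then
    echo "inside a submodule"
  elif [ "$gitdir" = "$common" ] && [ -f "$(git rev-parse --show-toplevel)/.git" ]; then
    # A main checkout whose .git is a file keeps its git directory elsewhere.
    echo "separate git directory"
  fi

  # --shared and --reference clones borrow objects through this file.
  if [ -s "$common/objects/info/alternates" ]; then
    echo "clone borrows objects (--shared or --reference)"
  fi
  if [ -n "$(git config --get core.worktree)" ]; then
    echo "core.worktree is set"
  fi
  if [ "$(git config --get extensions.refStorage)" = reftable ]; then
    echo "refs use the reftable format"
  fi
  if [ "$gitdir" != "$common" ] && [ -s "$gitdir/config.worktree" ]; then
    echo "linked worktree has its own config.worktree"
  fi
}
```

Empty output doesn't guarantee the upload succeeds; the error Claude Code prints remains the authoritative cause.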

On macOS, Linux, and WSL, a partial clone made with `git clone --filter` uploads as a snapshot of its working tree without history, as long as the clone holds every tracked file locally.
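
To see whether a partial clone holds every tracked file, you can count the objects in the current commit's tree that are missing locally. This is a minimal sketch; `count_missing_objects` is a hypothetical helper, and treating `HEAD`'s tree as the set of tracked files is an assumption.

```bash theme={null}
# count_missing_objects is a hypothetical helper.
# Assumption: HEAD's tree stands in for "every tracked file".
count_missing_objects() {
  # --missing=print lists absent objects with a "?" prefix instead of
  # fetching them. grep -c exits 1 on zero matches, hence the "|| true".
  git rev-list --objects --missing=print --no-walk HEAD | grep -c '^?' || true
}
```

A count of `0` suggests the clone has everything the snapshot needs.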

For `claude --cloud`, if the repository is on GitHub, you can avoid the upload and its requirements: push your branch, install the Claude GitHub App on the repository, and start the session again so that it clones from GitHub.

### Send follow-ups from the CLI

You can send a follow-up message to a running cloud session, wherever it executes, from the `claude` CLI on any machine where you're logged in with `claude auth login`. The CLI authenticates with your Anthropic account credentials and sends no local session state, so the command doesn't need to run from the machine that started the session.

The command posts one message and exits:

```bash theme={null}
claude -p "your message" --cloud <session-id>
```

The CLI queues the message into the session and exits without waiting for a reply. Use it to steer a long-running session, queue the next step while the current one is still finishing, or send follow-ups from a [CI script](/docs/en/self-hosted-environments-testing#run-the-test-loop). You can also pipe the message on stdin instead of passing it as an argument: `echo "your message" | claude -p --cloud <session-id>`.

For `<session-id>`, pass the bare ID, such as `session_...` or `cse_...`, or the session's `claude.ai/code/<id>` URL, with or without the scheme or query string. To copy the ID, hover over the session in the sidebar at claude.ai/code, open its **⋯** menu, and select **Copy > Session ID**.
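
The stdin form suits messages built from command output. As a sketch, the hypothetical `send_failure_log` helper below sends the end of a test log to a session; the 50-line cutoff and message wording are arbitrary choices.

```bash theme={null}
# send_failure_log is a hypothetical helper; 50 lines is an arbitrary cutoff.
# Usage: send_failure_log <session-id-or-url> <log-file>
send_failure_log() {
  # Group the instruction and the log excerpt into one message on stdin.
  {
    echo "The test run failed. Fix the cause shown at the end of this log:"
    tail -n 50 "$2"
  } | claude -p --cloud "$1"
}
```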

> [!NOTE]
>
> `--cloud` requires a claude.ai account. It's not available when Claude Code is configured for Amazon Bedrock, Google Cloud's Agent Platform, or another third-party provider. An [LLM gateway](/docs/en/llm-gateway) configured only through `ANTHROPIC_BASE_URL` doesn't count as a third-party provider for this check, but you still need to sign in with `claude auth login`. Your organization's `allow_remote_sessions` policy must also be enabled. See [Cloud sessions are disabled by your organization's policy](/docs/en/errors#cloud-sessions-are-disabled-by-your-organizations-policy).

#### Output

When `claude -p --cloud <session-id>` sends your message to a cloud session, it prints the session ID and a link to view the session:

```
Sent to cloud session.
Session ID: session_01HJKLMNOPQRSTUVWXYZ
View: https://claude.ai/code/session_01HJKLMNOPQRSTUVWXYZ?from=cli&m=0
```

Pass `--output-format json` for a machine-readable result: `{ok, session_id, url}` on success, or `{ok: false, session_id, error}` when the send fails, for example when the session is missing or archived. Configuration errors, such as an unsupported provider or a disabled organization policy, print to stderr without JSON. `--output-format stream-json` isn't supported with `--cloud <session-id>`.
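
A script therefore has three outcomes to handle: success, a failed send, and a configuration error with no JSON. This is a minimal sketch; `send_followup` and its return codes are hypothetical.

```bash theme={null}
# send_followup is a hypothetical helper with made-up return codes:
# 0 = sent, 1 = send failed, 2 = configuration error.
# Usage: send_followup <session-id> "<message>"
send_followup() {
  local out

  # Ignore the exit status and decide from the output instead.
  out=$(claude -p "$2" --cloud "$1" --output-format json) || true

  # Configuration errors print to stderr without JSON.
  if ! printf '%s\n' "$out" | grep -q '"ok"'; then
    echo "configuration error; see the message on stderr" >&2
    return 2
  fi

  # Match "ok": true with or without whitespace around the colon.
  if printf '%s\n' "$out" | grep -Eq '"ok"[[:space:]]*:[[:space:]]*true'; then
    echo "sent"
    return 0
  fi

  echo "send failed: $out" >&2
  return 1
}
```

The `grep` match keeps the helper free of dependencies. To read the `url` or `error` fields, use a JSON parser such as `jq`.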

If the send fails, see [Errors when sending to a cloud session](#errors-when-sending-to-a-cloud-session).

### Continue a cloud session in your terminal

Pull a cloud session into your terminal using any of these:

* **Using `--teleport`**: from the command line, run `claude --teleport` for an interactive session picker, or `claude --teleport <session-id>` to resume a specific session directly. [`--resume`](/docs/en/sessions#resume-a-session) reopens a conversation from this machine's local history and doesn't list cloud sessions.
* **Using `/teleport`**: inside an existing CLI session, run `/teleport` or `/tp` to open the same session picker without restarting Claude Code.
* **From claude.ai/code**: select **Open in > Terminal (copy command)** from the session menu, then paste the command into your terminal.
* **From inside the cloud session**: type `/teleport` to get the `claude --teleport <session-id>` command for that session. Run that command from a checkout of the session's repository.

When you teleport a session, Claude Code verifies that you're in the correct repository and loads the conversation into your terminal. To get the session's branch too, check the [requirements](#teleport-requirements) and run `claude --teleport`.

> [!NOTE]
>
> If Claude Code has [compacted](/docs/en/context-window#what-survives-compaction) the cloud session, which it does automatically in a long session, the earlier messages it summarized aren't copied to your terminal. Claude continues from the summary. To read the original messages, scroll up in the cloud session on claude.ai or in the Claude mobile app.

The terminal gets its own copy of the session: new work there stays local and doesn't appear in the cloud session on claude.ai or the Claude mobile app. To keep steering from your phone after teleporting, start [`/remote-control`](/docs/en/remote-control#start-a-remote-control-session) in the local session.

#### Teleport requirements

Check these requirements before you teleport a session.

| Requirement | Details |
| - | - |
| Clean git state | Commit your changes first, or stash them when Teleport prompts you. |
| Correct repository | You must run `--teleport` from a checkout of the same repository, not a fork. If you run it from a checkout of a different repository, Claude Code shows an error that names both the session's repository and your checkout's. If Claude Code can't parse your remote into a hostname, for example an SSH host alias like `git@work:owner/repo.git`, it asks you to confirm, and accepts the checkout when the remote's owner and repository name match the session's repository. |
| Branch available | The branch from the cloud session must have been pushed to the remote. If `claude --teleport` prints `was not checked out`, stop any commands Claude is still running in your checkout, then run the git commands it prints in your own terminal. |
| Same account | You must be authenticated to the same claude.ai account used in the cloud session. |
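
You can check the first two requirements locally before you teleport. This sketch assumes the remote is named `origin` and compares only the owner and repository name; `teleport_if_ready` is a hypothetical wrapper, not the check Claude Code runs.

```bash theme={null}
# teleport_if_ready is a hypothetical wrapper; origin is an assumed remote name.
# Usage: teleport_if_ready <owner>/<repo> <session-id>
teleport_if_ready() {
  local url

  # Any porcelain output means modified, staged, or untracked files.
  if [ -n "$(git status --porcelain)" ]; then
    echo "working tree is not clean; commit or stash first" >&2
    return 1
  fi

  # Accept HTTPS (host/owner/repo) and SSH (host:owner/repo) remote forms.
  url=$(git remote get-url origin) || return 1
  case "${url%.git}" in
    *[:/]"$1") ;;
    *)
      echo "origin is $url, expected $1" >&2
      return 1
      ;;
  esac

  claude --teleport "$2"
}
```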

When teleport fetches the session's branch, the fetch never waits for input in your terminal. If git or ssh would ask for a password, a key passphrase, or confirmation of a new SSH host, the fetch fails, and the checkout then works only if your local clone already has the branch. To avoid the two SSH prompts, load your key into `ssh-agent` so no passphrase is needed, and run `git fetch` once by hand to record the host before you teleport.
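
A minimal sketch of that SSH preparation, assuming OpenSSH and a remote named `origin`. The `prepare_ssh_for_teleport` helper is hypothetical, and its last step only approximates teleport's non-interactive fetch.

```bash theme={null}
# prepare_ssh_for_teleport is a hypothetical helper; origin is an assumed name.
# Usage: prepare_ssh_for_teleport <path-to-private-key>
prepare_ssh_for_teleport() {
  # Start an agent only if this shell doesn't already point at one.
  if [ -z "${SSH_AUTH_SOCK:-}" ]; then
    eval "$(ssh-agent -s)" >/dev/null
  fi

  # Enter the passphrase once; the agent holds the unlocked key.
  ssh-add "$1" || return 1

  # Interactive fetch: confirm the new host so ssh records it.
  git fetch origin || return 1

  # Repeat with prompts disabled to confirm no input is needed anymore.
  GIT_TERMINAL_PROMPT=0 GIT_SSH_COMMAND='ssh -o BatchMode=yes' git fetch origin
}
```

Run `claude --teleport` from the same shell afterward so it can reach the agent.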

#### `--teleport` is unavailable

Teleport requires claude.ai subscription authentication. Find the case that matches yours:

* **You're signed in with an API key or Console account**: run `claude auth login` in your shell, then sign in with claude.ai
* **The error names your provider**: see the [error table](#errors-when-sending-to-a-cloud-session)
* **You sign in to claude.ai through an organization**: ask an [Owner](/docs/en/server-managed-settings#access-control) whether [cloud sessions are turned on](/docs/en/errors#cloud-sessions-are-disabled-by-your-organizations-policy)

## Work with sessions

Sessions appear in the sidebar at claude.ai/code. From there you can review changes, share with teammates, archive finished work, or delete sessions.

### Permission modes in cloud sessions

Outside [Projects](/docs/en/claude-projects), you pick a cloud session's [permission mode](/docs/en/permission-modes) from the [mode dropdown](/docs/en/permission-modes#switch-permission-modes), both when you create the session and while it runs.

Claude Code resumes a session in the permission mode it was in when you do either of these:

* Reopen a session whose Anthropic-hosted [environment expired](#environment-expired)
* Send a message to a session that a self-hosted runner [released while it was idle](/docs/en/self-hosted-environments-reference#runner-cli-flags)

### Use a folder on your computer from a cloud session

Connect your computer to a cloud session so Claude can use tools and files that are only on that computer. For example, Claude can run an Xcode build on your Mac, read the result, and keep working in the cloud.

The session runs in the cloud but reaches your computer through Claude Desktop. Keep the app open on your computer, or the cloud session can't access your tools and files.

> [!NOTE]
>
> To run the session itself on your computer and access it from other devices, see [Remote Control](/docs/en/remote-control).
>
> You can connect a computer on Pro, Max, Ultra, and Team plans, in sessions you start yourself outside a [project](/docs/en/claude-projects). The requirements depend on your plan:
>
> * **Pro, Max, and Ultra**: [Claude Desktop](/docs/en/desktop) v5.11492.5 or later on macOS or Linux, or v19.28495.0 or later on x64 Windows. Connecting a Windows computer is rolling out gradually.
> * **Team**: Claude Desktop v19.28495.0 or later on macOS or Linux. An [Owner](/docs/en/server-managed-settings#access-control) also needs to turn on both the **Remote Control** and **Remote tool calling** toggles at [**Organization settings > Claude Code**](https://claude.ai/admin-settings/claude-code).

#### Set up Claude Desktop

To let cloud sessions connect to your computer, open **Settings > Code** or **Settings > Claude Code** in Claude Desktop, scroll to the **Remote Control** group, and make these changes:

* Set the **Use Remote Control from your phone and other devices** dropdown to **Continue and start new sessions** or **Only start new sessions**.
* Under **Cloud sessions on this computer**, turn on the **Let cloud sessions use this computer** toggle, then select the **Allow** button.
* If the folder you want Claude to work in, such as your Xcode project, isn't in the **Folders** list, select the **Add folder** button.

On Windows, if Claude can't use your computer, look for a line under **Folders** that says why.

#### Connect a session to your computer

Start a new cloud session and send a request such as "Run the Xcode build on my Mac". If Claude asks whether you trust the session's repositories, check the list and confirm. Claude then asks to use a folder on your computer. Before you select the **Allow** button, know what connecting changes:

* **Which files Claude uses**: Claude uses the files in that folder, which are separate from the session's cloud copy of your repository. If the folder is a clone of a GitHub repository the session can push to, ask Claude to push its cloud changes and pull them into the folder.
* **What Claude can reach**: commands start in the folder, but Claude can reach files outside it. In [auto mode](/docs/en/permission-modes#eliminate-prompts-with-auto-mode) it runs commands and edits files without asking first. On macOS or Linux, it can also run commands without asking in [plan mode](/docs/en/permission-modes#analyze-before-you-edit-with-plan-mode).
* **How to limit Claude**: add [deny rules](/docs/en/permissions#manage-permissions) to `~/.claude/settings.json` on your computer. On macOS or Linux, also turn on the [sandbox](/docs/en/sandboxing) for shell commands. On Windows, commands run without a sandbox.
* **Sharing and sign-in**: you can't share the session, and it opens only on [trusted devices](/docs/en/remote-control#trusted-devices), so a browser or Desktop app that isn't trusted yet can ask you to sign in again. Both limits stay on the session after you disconnect.
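
As a starting point for limiting Claude, the sketch below writes a settings file with deny rules and the sandbox turned on. The `write_starter_settings` helper is hypothetical, the denied paths are example choices, and the rule syntax and `sandbox.enabled` key are assumed from the permissions and sandbox pages, so check them there.

```bash theme={null}
# write_starter_settings is a hypothetical helper. The denied paths are
# examples, and the rule syntax and sandbox key are assumptions to verify.
# Usage: write_starter_settings [settings-file]
write_starter_settings() {
  local file="${1:-$HOME/.claude/settings.json}"

  # Never overwrite existing settings.
  if [ -e "$file" ]; then
    echo "$file already exists; merge the rules by hand" >&2
    return 1
  fi

  mkdir -p "$(dirname "$file")" || return 1
  cat >"$file" <<'EOF'
{
  "permissions": {
    "deny": ["Read(~/.ssh/**)", "Edit(~/.ssh/**)", "Read(~/.aws/**)"]
  },
  "sandbox": {
    "enabled": true
  }
}
EOF
}
```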

To disconnect your computer on claude.ai or in Desktop, select its label at the top of the session, then the **Disconnect** button.

### Review changes

After Claude pushes its changes to a branch, the **Changes** card in the panel beside the chat shows the lines added and removed, such as `+42 -18`. Click the line counts on the **Changes** card to open the diff view.

* To show the panel when it's hidden, click **Activity panel** or **Show session rail** in the session's title bar.
  * If you don't see either button, open the title bar's **⋯** menu. Select **View options** or **More > View options**, then select **Show session rail**.
* You can also [open **Changes** as a pane](/docs/en/desktop#arrange-your-workspace).

In the diff view, you can comment on lines and compare against another branch:

* **Comment**: leave inline comments on specific lines, then send the comments to Claude with your next message
* **Compare**: the diff view compares the session's changes against its base branch by default. To compare against any other branch in the repository, select **Compare against** and pick one

Claude Code computes these diffs from raw git blob content, so diff drivers and `textconv` filters configured in the repository don't apply.
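
If your local `git diff` looks different from the diff view, you can turn off external diff drivers and `textconv` locally to get a closer match. This sketch assumes a remote named `origin` and a comparison from the merge base; `raw_branch_diff` is a hypothetical helper.

```bash theme={null}
# raw_branch_diff is a hypothetical helper; origin and the merge-base
# comparison are assumptions about how to approximate the diff view.
# Usage: raw_branch_diff <base-branch> <session-branch>
raw_branch_diff() {
  git fetch --quiet origin || return 1

  # Skip external diff commands and textconv filters. The three dots show
  # changes on the session branch since it diverged from the base.
  git diff --no-ext-diff --no-textconv "origin/$1...origin/$2"
}
```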

These steps are covered elsewhere:

* **The full walkthrough, including PR creation**: see [Review and iterate](/docs/en/web-quickstart#review-and-iterate)
* **Having Claude monitor the PR for CI failures and review comments automatically**: see [Auto-fix pull requests](#auto-fix-pull-requests)

#### Troubleshoot a missing file in the diff view

A file you expected can be missing from the diff view's file list when it compares against the base branch:

* **No changes pushed yet**: the list can omit changes made by commands Claude ran, such as a formatter
* **Changes pushed**: the list can omit changes made after the last push

To add a missing change to the list, ask Claude to commit and push.

### Manage context

Cloud sessions support [built-in commands](/docs/en/commands) that produce text output. Commands that only run in the terminal interface, such as `/resume`, aren't available. Commands that open a picker or panel in the terminal behave differently in cloud sessions:

* **`/model`, `/effort`, `/color`, and `/rename`**: pass the value as an argument, for example `/model sonnet`, instead of opening the terminal picker or slider. The argument forms follow each command's [availability notes](/docs/en/commands#all-commands).
* **`/fast`**: toggles [fast mode](/docs/en/fast-mode#use-fast-mode-in-cloud-sessions) for the session when fast mode is [available on your account](/docs/en/fast-mode#requirements). Requires Claude Code v2.1.271 or later in the session's environment.
* **`/config`**: in your browser at claude.ai/code, opens **Settings > Code**. To change a setting for a cloud session, set an [environment variable](/docs/en/cloud-environments#set-environment-variables) on the environment. In a [session that reads your repository's `.claude/settings.json`](/docs/en/settings#settings-in-cloud-sessions), you can instead commit the key to that file.

For context management in a cloud session outside a [project's threads](/docs/en/claude-projects#choose-models-and-let-claude-manage-context):

| Command | Works in cloud sessions | Notes |
| :- | :- | :- |
| `/compact` | Yes | Summarizes the conversation to free up context. Accepts optional focus instructions like `/compact keep the test output` |
| `/context` | Yes | Shows what's currently in the context window |
| `/clear` | Yes | Starts a fresh conversation with empty context in the same cloud session |

On these models, a cloud session can reach the context limit before it compacts:

* Claude Haiku 4.5, Claude Sonnet 4.5, Claude Opus 4.5, and earlier models
* Sonnet 4.6 and Opus 4.6 with [extended context](/docs/en/model-config#extended-context)

On other models, a cloud session compacts automatically before the conversation fills the [auto-compact window](/docs/en/model-config#set-the-auto-compact-window). To compact earlier on any model, set a smaller window, such as `150000` tokens, with [`CLAUDE_CODE_AUTO_COMPACT_WINDOW`](/docs/en/env-vars) in your [environment variables](/docs/en/cloud-environments#set-environment-variables).
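
For example, assuming the environment's variables are entered as `KEY=value` lines, the entry would look like this:

```bash theme={null}
# Assumes the environment accepts one KEY=value pair per line.
CLAUDE_CODE_AUTO_COMPACT_WINDOW=150000
```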

#### Use subagents

Claude can spawn [subagents](/docs/en/sub-agents) with the Agent tool to offload research or parallel work into a separate context window, keeping the main conversation lighter. Subagents defined in your repo's `.claude/agents/` directory load automatically. For a project, check [which threads load a repository's subagents](/docs/en/claude-projects#what-threads-pick-up-from-your-repositories).
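
When the cloud VM clones your repository from GitHub, a subagent file has to be committed and pushed before a session can load it. This is a minimal sketch: the `add_research_agent` helper, the `code-researcher` subagent, and its prompt are hypothetical, and the frontmatter fields are assumed from the subagents page.

```bash theme={null}
# add_research_agent and code-researcher are hypothetical names.
# The frontmatter fields are assumptions to verify on the subagents page.
# Run from the repository root; origin is an assumed remote name.
add_research_agent() {
  local file=".claude/agents/code-researcher.md"

  mkdir -p .claude/agents || return 1
  cat >"$file" <<'EOF'
---
name: code-researcher
description: Searches the codebase and summarizes findings. Use for read-only research.
tools: Read, Grep, Glob
---

Search the repository for code related to the question you're given.
Reply with a short summary and the file paths that support it.
EOF

  # Commit and push so that the cloud clone includes the file.
  git add -- "$file" &&
    git commit -m "Add code-researcher subagent" -- "$file" &&
    git push -u origin HEAD
}
```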

### Plugin suggestions in the conversation

A card in the conversation that lists one or more [plugins](/docs/en/plugins/overview), with an **Add** button, means Claude is suggesting plugins for your task. Claude can make these suggestions without you asking. You don't have to respond, and Claude carries on with the task either way.

#### Add or remove a suggested plugin

Select **Add** on a plugin to turn it on for your claude.ai account, where it stays on after the session ends. To undo, open the added plugin from the card, select **Manage** to reach the plugin's page on claude.ai, and remove the plugin from that page.

#### Turn off plugin suggestions

To stop Claude from suggesting plugins, deny the `SearchPlugins` and `SuggestPluginInstall` tools with [permission rules](/docs/en/permissions#manage-permissions).

In a [session that reads your repository's `.claude/settings.json`](/docs/en/settings#settings-in-cloud-sessions), commit the rules to that file, listing both tool names under `permissions.deny`:

```json theme={null}
{
  "permissions": {
    "deny": ["SearchPlugins", "SuggestPluginInstall"]
  }
}
```

Claude Code ignores permission rules in the repository's `.claude/settings.json`, including these deny rules, when the [managed settings](/docs/en/managed-settings) that apply to the session set [`allowManagedPermissionRulesOnly`](/docs/en/settings-reference#allowmanagedpermissionrulesonly). In that case, put the rules in those managed settings instead. For other setups, such as a session with several repositories or a cloud thread in a project, see which [settings reach a cloud session](/docs/en/settings#settings-in-cloud-sessions).

### Take back a queued message

If you send a message while Claude is working, the message queues until Claude reads it. To take a queued message back, click the ✕ on it. The text returns to the message box so you can edit it or send something else.

If Claude has already read the message, it stays in the conversation.

### Share sessions

See [Share a cloud or Remote Control session](/docs/en/share-sessions) for how to share a session by link, what recipients can read, and how to stop sharing.

### Archive sessions

Archive a session to remove it from the sidebar's session list. To archive one, hover over it in the sidebar, open its **⋯** menu, and select **Archive**.

#### Find an archived session

To see your archived sessions, go to the [archived sessions list](https://claude.ai/code/sessions?surface=archived) at claude.ai/code. To put one back in the sidebar's session list, hover over it, open its **⋯** menu, and select **Unarchive**.

### Delete sessions

Deleting a session removes it from [claude.ai/code](https://claude.ai/code), and you can't undo it. You can delete a session from the sidebar, from the session menu, or from the archived sessions list:

* **From the sidebar**: hover over the session, open its **⋯** menu, and select **Delete**
* **From the session menu**: open a session, open the **⋯** menu next to the session title, and select **Delete**
* **From the archived sessions list**: [find the archived session](#find-an-archived-session), hover over it, open its **⋯** menu, and select **Delete**

In each case, you're asked to confirm before the session is deleted.

## Auto-fix pull requests

Claude can watch a pull request and automatically respond to CI failures and review comments.

> [!NOTE]
>
> Auto-fix requires the Claude GitHub App to be installed on your repository. If you haven't already, install it from the [GitHub App page](https://github.com/apps/claude).

How you turn on auto-fix depends on where the PR came from and which device you're using:

* **PRs created in a cloud session**: open the session at claude.ai/code and find the pull request in the [**Changes** card](#review-changes). Open the **⋯** menu next to the pull request's title and turn on **Auto-fix**
* **From your terminal**: run [`/autofix-pr`](/docs/en/commands#all-commands) while on the PR's branch. Claude Code detects the open PR with `gh`, spawns a cloud session, and turns on auto-fix in one step
* **From the mobile app**: tell Claude to auto-fix the PR, for example "watch this PR and fix any CI failures or review comments"
* **Any existing PR**: paste the PR URL into a session and tell Claude to auto-fix it
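
The terminal route needs you on the branch of an open PR. The following is a minimal sketch of that setup, assuming `gh` is installed and signed in. The function name `start_on_pr_branch` is hypothetical.

```shell theme={null}
# Hypothetical helper: check out an open PR's branch, then start Claude Code.
# Assumption: gh is installed and authenticated for this repository.
start_on_pr_branch() {
  pr=$1
  # Stop early if the PR is already merged or closed.
  state=$(gh pr view "$pr" --json state --jq .state) || return 1
  if [ "$state" != "OPEN" ]; then
    echo "PR $pr is $state, so there is no open PR to watch" >&2
    return 1
  fi
  gh pr checkout "$pr" || return 1
  # Enter /autofix-pr at the prompt that opens.
  claude
}
```

Call `start_on_pr_branch` with the PR number, then run `/autofix-pr` in the session.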

To stop monitoring, turn off **Auto-fix** in the pull request's **⋯** menu in the session's [**Changes** card](#review-changes), or tell Claude to stop watching the PR.

In a repository where PR Steward works on your pull requests, the **Auto-fix** toggle is unavailable. A request to auto-fix a pull request that PR Steward is watching fails. See [Auto-fix is unavailable](/docs/en/pr-steward-troubleshooting#auto-fix-is-unavailable).

### How Claude responds to PR activity

When auto-fix is active, Claude receives GitHub events for the PR, including new review comments and CI check failures. For each event, Claude investigates and decides how to proceed:

* **Clear fixes**: if Claude is confident in a fix and it doesn't conflict with earlier instructions, Claude makes the change, pushes it, and explains in the session what it did
* **Ambiguous requests**: if a reviewer's comment could be interpreted multiple ways or involves something architecturally significant, Claude asks you before acting
* **Duplicate or no-action events**: if an event is a duplicate or requires no change, Claude notes it in the session and moves on

GitHub doesn't emit a webhook when the base branch advances and creates a merge conflict, so auto-fix can't react to conflicts on its own. To resolve a conflict, open the session and ask Claude to rebase.
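
Because no event arrives for a conflict, one option is to check for it yourself and send the rebase request from the CLI. This sketch assumes `gh` is signed in and that you know the session ID. The function name and the message wording are hypothetical.

```shell theme={null}
# Hypothetical helper: ask a cloud session to rebase when GitHub reports a conflict.
# Assumption: gh is authenticated and $2 is the ID of the session watching the PR.
request_rebase_if_conflicted() {
  pr=$1
  session_id=$2
  mergeable=$(gh pr view "$pr" --json mergeable --jq .mergeable) || return 1
  if [ "$mergeable" = "CONFLICTING" ]; then
    claude -p "Rebase this PR on its base branch and resolve the conflicts" --cloud "$session_id"
  else
    echo "No conflict reported for PR $pr ($mergeable)"
  fi
}
```

GitHub can report `UNKNOWN` while it's still computing mergeability, so run the check again if you see that value.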

Claude may reply to review comment threads on GitHub as part of resolving them. The replies are posted from your GitHub account, so they appear under your username, but each one is labeled as coming from Claude Code so reviewers know the agent wrote it, not you.

> [!WARNING]
>
> If your repository uses comment-triggered automation such as Atlantis, Terraform Cloud, or custom GitHub Actions that run on `issue_comment` events, the replies Claude posts on your behalf can trigger those workflows. Review your repository's automation before enabling auto-fix, and consider leaving it off for repositories where a PR comment can deploy infrastructure or run privileged operations.
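
As a starting point for that review, this sketch lists workflow files that mention a comment event. It assumes your workflows live in `.github/workflows` and also matches `pull_request_review_comment`, the GitHub Actions event for review thread comments. The function name is hypothetical.

```shell theme={null}
# Hypothetical helper: list files that mention a comment-triggered event.
# Assumption: workflows are in .github/workflows unless you pass another directory.
list_comment_workflows() {
  dir=${1:-.github/workflows}
  # -r searches recursively, -l prints only file names, -E enables alternation.
  grep -rlE 'issue_comment|pull_request_review_comment' "$dir"
}
```

A text search only covers GitHub Actions files. Check services that receive webhooks directly, such as Atlantis, separately.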

## Find high-value work with `/big-bets`

`/big-bets` finds and ranks the large jobs, such as a new feature or a cost fix, that could make or save you the most money. Claude researches your repository or idea in a cloud session, using sources such as your code, issues, git history, and the web. You see an estimate of what each job is worth and choose which jobs Claude works on.

Use `/big-bets` on a work or personal project when you're deciding which large job to take on next, for example:

* **A cost keeps growing**: find work that lowers one of your largest bills
* **You're losing revenue**: find work that collects revenue you haven't billed or keeps customers from leaving
* **A goal seems out of reach**: see what Claude could build, and how long Claude would take compared with a human team
* **You have an idea, with or without a repository**: describe it to see what it could be worth and how it ranks against other jobs

> [!NOTE]
>
> `/big-bets` is in public beta on [some plans](/docs/en/feature-availability#availability-by-subscription-plan). It's unavailable in organizations with the [HIPAA configuration](/docs/en/hipaa-setup#what-developers-see-in-cloud-sessions).
>
> If you see `Ask your admin to turn on /big-bets` on a Team plan, ask an [Owner](/docs/en/server-managed-settings#access-control) to turn on the **Big bets** toggle at [**Organization settings > Claude Code**](https://claude.ai/admin-settings/claude-code).

### Run `/big-bets`

To have Claude find and rank high-value jobs, enter `/big-bets` at the Claude Code prompt or in a [new cloud session](https://claude.ai/code?q=/big-bets). The command requires access to [auto mode](/docs/en/permission-modes#eliminate-prompts-with-auto-mode).

To focus the search on a goal or an idea, add a prompt after the command:

```text theme={null}
/big-bets cut our cloud bill
```

The dialog that opens tells you if the run uploads your repository. After you confirm the run, a cloud session starts in auto mode. Most runs finish within an hour.

To help Claude find more jobs, open the cloud session after it starts and attach your project's bills and usage data. Claude can also use the [connectors](/docs/en/mcp#how-connectors-reach-claude-code) you've set up. To point Claude at one, name it in a message in the session.

### Start a job from the `/big-bets` results

When a `/big-bets` run finishes, Claude posts the results in the cloud session. To have Claude do a job, reply in the session with the job's number. If [artifacts are available](/docs/en/artifacts#availability) to you, you can also open the linked artifact, click **Start** on a job, and send the prepared message.

## Security and isolation

By default, a cloud session runs its shell commands and file edits in an isolated, Anthropic-managed VM. Sessions your organization routes to a [self-hosted environment](/docs/en/self-hosted-environments) run on your own infrastructure instead, where isolation and network egress are your deployment's responsibility.

* **Network access controls**: in Anthropic-hosted environments, network access from the session's VM is limited by default and can be disabled. See [Network access](/docs/en/cloud-environments#network-access) for the access levels, the [default allowed domains](/docs/en/cloud-environments#default-allowed-domains), and the traffic that doesn't go through the allowlist. With network access disabled, Claude Code can still communicate with the Anthropic API, which may allow data to exit the VM
* **Credential protection**: in Anthropic-hosted environments, git credentials and signing keys stay outside the sandbox, and a proxy authenticates on the session's behalf with scoped credentials. In a self-hosted environment, your deployment supplies git credentials; see [Configure git](/docs/en/self-hosted-environments-deploy#configure-git)
* **Network secrets**: in Anthropic-hosted environments, keys you [add to a cloud environment](/docs/en/cloud-environments#add-network-secrets) are stored outside the sandbox and attached to matching requests after those requests leave the session. A self-hosted environment doesn't have network secrets
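
To get a rough view of how the network controls apply to a given host, you could ask Claude to run a probe like this one inside the session. It's a sketch that assumes `curl` is available on the VM, and the function name is hypothetical.

```shell theme={null}
# Hypothetical helper: report whether an HTTPS request to a host gets a response.
# Assumption: curl is installed in the session's VM.
probe_host() {
  # curl writes 000 as the status code when it receives no HTTP response.
  code=$(curl -s -o /dev/null --max-time 10 -w '%{http_code}' "https://$1/") || true
  if [ "$code" = "000" ]; then
    echo "$1: no HTTP response"
  else
    echo "$1: HTTP $code"
  fi
}
```

Treat the result as a hint: a missing response can also mean the host is down, and a status code might come from an intermediary rather than the host.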

## Troubleshooting

For runtime API errors that appear in the conversation, such as `API Error: 500`, `529 Overloaded`, `429`, or `Prompt is too long`, see the [Error reference](/docs/en/errors).

### Session creation failed

If a new session fails to start with `Session creation failed` or stalls at provisioning, Claude Code couldn't allocate a VM for it.

* Check [status.claude.com](https://status.claude.com) for cloud session incidents
* Retry after a minute, as capacity is provisioned on demand
* Confirm your GitHub connection can reach the repository by following [No repositories appear after connecting GitHub](/docs/en/web-quickstart#no-repositories-appear-after-connecting-github)

### Your new session couldn't start

When you see this notice, your prompt is back in the box you sent it from. What to do next depends on the cause:

* **Connection lost**: check your internet connection and any VPN or proxy you use, then send your prompt again
* **Server error**: wait a moment, then send your prompt again. If the notice reappears, check [status.claude.com](https://status.claude.com)

### Can't rewind to this message

**Rewind to here** fails with this error on any message except the newest when your session runs on a [self-hosted runner](/docs/en/self-hosted-environments) with Claude Code before v2.1.246. Ask whoever runs your organization's runners to [upgrade them](/docs/en/self-hosted-environments-deploy#pin-the-version).
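
Whoever runs the runners could confirm the cause with a version check like this sketch. It assumes `claude --version` prints a `major.minor.patch` number as its first word, and both function names are hypothetical.

```shell theme={null}
# Hypothetical helper: succeed when version $1 is greater than or equal to $2.
version_at_least() {
  # Sort both versions numerically by major, minor, and patch, then keep the lower one.
  lowest=$(printf '%s\n%s\n' "$1" "$2" | sort -t. -k1,1n -k2,2n -k3,3n | head -n 1)
  [ "$lowest" = "$2" ]
}

# Hypothetical helper: compare the installed version against v2.1.246.
# Assumption: the version number is the first word of `claude --version`.
check_rewind_support() {
  installed=$(claude --version | cut -d' ' -f1)
  if version_at_least "$installed" 2.1.246; then
    echo "$installed is new enough"
  else
    echo "$installed needs an upgrade"
  fi
}
```

The numeric sort matters because a plain string comparison would rank `2.1.99` above `2.1.246`.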

### Unable to get organization UUID

`claude --cloud` and `claude --teleport` require sign-in with a claude.ai account. If you authenticate with an API key or a Console sign-in instead, or your stored account details are stale, you see a message such as:

* `Unable to get organization UUID`
* ``Cloud sessions need a claude.ai sign-in. Run `claude auth login` (or /login in a local session), then try again.``
* ``Cloud sessions aren't available with this Console sign-in. They need a claude.ai sign-in. Run `claude auth login` (or /login in a local session), then try again.``
* `Couldn't load cloud sessions` in the session picker, when you run `claude --teleport` without a session ID. Before v2.1.328, it read `Couldn't load Claude Code sessions` or `Error loading Claude Code sessions`

Run [`claude auth login`](/docs/en/cli-reference#cli-commands) in your shell to sign in with your claude.ai account, then retry the command. Inside a running session, `/login` does the same. If the error names your provider instead, see the [error table](#errors-when-sending-to-a-cloud-session).
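
The two steps can be chained so the retry only runs after sign-in succeeds. This sketch assumes `claude auth login` exits with a non-zero status when sign-in fails, and the function name is hypothetical.

```shell theme={null}
# Hypothetical helper: sign in, then rerun claude with the original arguments.
# Assumption: a failed sign-in returns a non-zero exit status.
login_and_retry() {
  claude auth login || return 1
  claude "$@"
}
```

For example, `login_and_retry --teleport` signs in and then reopens the session picker.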

### Branch is not on GitHub

When `claude --cloud` prints a line starting with `Branch <name> is not on GitHub`, the cloud session still starts, but not from your branch. The line names where the session starts instead: a pushed commit from your branch's history, or the repository's default branch. Commits that exist only on your machine and uncommitted changes aren't in the session.

You see this line when, for example, you never pushed the branch, or GitHub deleted it after its pull request merged. If the starting point the line names has what your task needs, use the session as it is. Otherwise, push the branch and start a new session so that it clones your branch.
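
The push-then-start sequence can be sketched as follows. It assumes your GitHub remote is named `origin` and that `claude --cloud` accepts the task description as its argument. The function name is hypothetical.

```shell theme={null}
# Hypothetical helper: push the current branch, then start a new cloud session.
# Assumptions: the GitHub remote is "origin", and --cloud takes the task text.
push_then_start_cloud() {
  task=$1
  # Fails on a detached HEAD, where there is no branch to push.
  branch=$(git symbolic-ref --short HEAD) || return 1
  # Pushing doesn't include uncommitted changes, so stop if there are any.
  if [ -n "$(git status --porcelain)" ]; then
    echo "Commit or stash your changes first" >&2
    return 1
  fi
  git push -u origin "$branch" || return 1
  claude --cloud "$task"
}
```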

### Your organization doesn't allow this upload

While the [**Allow self-hosted environments** setting](/docs/en/self-hosted-environments#availability-and-limitations) is on for your organization, a [`/big-bets`](#big-bets) run that needs to upload your repository stops with `Your organization doesn’t allow this upload`. To avoid the upload, push the repository to github.com and install the [Claude GitHub App](#github-authentication-options) on it.

### Remote Control session expired or access denied

`--teleport` connects through the same Remote Control session infrastructure that cloud sessions use, so authentication and session-expiry errors surface with Remote Control wording. You may see `Remote Control session expired` or `Access denied`. The connection token is short-lived and scoped to your account.

* Run `/login` locally to refresh your credentials, then reconnect
* Confirm you're signed in to the account that owns the session
* If you see `Remote Control may not be available for this organization`, an Owner hasn't enabled cloud sessions for your organization

### `Sign in again to load this session` in a cloud session

A cloud session can ask you to sign in again after you [connect your computer](#connect-a-session-to-your-computer) to it, even if the **Require trusted devices** setting is off.

To stop the sign-in prompts, move your work to a new cloud session:

1. If the session [can push to a repository](#limitations), sign in and ask Claude to commit and push your work.
2. Start a new cloud session [from the pushed branch](/docs/en/web-quickstart#start-a-task) without connecting your computer.

### Errors when sending to a cloud session

These errors come from running `claude` with [`--cloud <session-id>`](#send-follow-ups-from-the-cli), with or without `-p`. The CLI prefixes errors with `Error: `. A failed delivery is wrapped as `failed to send message to cloud session <id>: <reason>`.

| Message | What it means |
| - | - |
| `Cloud sessions aren't available with <provider>.` | Claude Code is configured for a third-party provider. The message names the provider with the label your configuration uses, such as `Amazon Bedrock` or `Google Vertex AI`. Remove that provider's configuration, for example by unsetting `CLAUDE_CODE_USE_BEDROCK`, and sign in with an Anthropic account (`claude auth login`). |
| `Cloud sessions are disabled by your organization's policy. Contact your organization admin to enable them.` | Your organization's `allow_remote_sessions` policy is off; see [Cloud sessions are disabled by your organization's policy](/docs/en/errors#cloud-sessions-are-disabled-by-your-organizations-policy). If the message instead names a credential this session is using, see [Cloud sessions use your claude.ai login](/docs/en/errors#cloud-sessions-use-your-claude-ai-login). |
| `Couldn't verify your organization's policy for cloud sessions. Check your network connection and try again.` | Claude Code hasn't finished loading your organization's policy, so it refuses the send rather than assume cloud sessions are allowed. Check your network connection and retry. |
| `Cloud sessions aren't available:` followed by a cause | Loading your organization's policy failed, and the rest of the message says how. Act on the cause it names; see [Couldn't verify your organization's policy for cloud sessions](/docs/en/errors#couldnt-verify-your-organizations-policy-for-cloud-sessions). |
| `Attaching to an existing cloud session is not enabled for your account.` | You ran `--cloud <session-id>` without `-p`. Send the message with `claude -p "your message" --cloud <session-id>`. |
| `Session not found: <id>` | The ID or URL doesn't match a session you can access. Check it against the session's claude.ai/code URL. |
| `cloud session <id> is archived and cannot accept new messages` | The session has been archived. Start a new session instead. |
| `--fork-session can't fork a cloud session, so nothing was opened or sent.` | To message the existing cloud session, run `claude -p "your message" --cloud <session-id>` without `--fork-session`. |
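
A script that sends follow-ups can match on a few of these messages to suggest a next step. This is a minimal sketch that assumes the CLI exits with a non-zero status on failure and that the message text stays as listed in the table. The function name and hint wording are hypothetical.

```shell theme={null}
# Hypothetical helper: send a message to a cloud session and add a hint on failure.
# Assumption: claude exits non-zero when the send fails.
send_to_cloud() {
  session_id=$1
  message=$2
  if output=$(claude -p "$message" --cloud "$session_id" 2>&1); then
    printf '%s\n' "$output"
    return 0
  fi
  # Match on fragments of the documented error messages.
  case $output in
    *"is archived"*) hint="start a new session" ;;
    *"Session not found"*) hint="check the ID against the session URL" ;;
    *"Check your network connection"*) hint="check the network and retry" ;;
    *) hint="see the error table" ;;
  esac
  printf '%s\nHint: %s\n' "$output" "$hint" >&2
  return 1
}
```

Printing the original output alongside the hint keeps the full reason visible when a message doesn't match any pattern.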

### Environment expired

In an Anthropic-hosted environment, a session's VM [pauses](/docs/en/cloud-environments#time-limits) after a period of inactivity and can later be reclaimed. A session counts as inactive while it waits for you to approve an [MCP connector](/docs/en/cloud-environments#network-access) tool call or to sign in to an MCP server. The session can expire during that wait.

An active session's VM is also reclaimed, at most 30 days after it was created.

If the VM was reclaimed, reopen the session from [claude.ai/code](https://claude.ai/code) to provision a fresh VM:

* **Restored**: your conversation history, and tracking of [MCP tasks](/docs/en/mcp#mcp-task-results-in-the-cloud) still running on a connector
* **Not restored**: other background work that was still running or pending, and files that were only on the reclaimed VM, including:
  * **Shell commands**: Claude Code tells Claude which commands stopped. Ask Claude to rerun the ones you still need.
  * **Subagents**: Claude Code tells Claude which subagents stopped, and which of those can be [resumed](/docs/en/sub-agents#resume-subagents) instead of started over. Ask Claude to continue their work.
  * **Session-scoped scheduled tasks**: Ask Claude to [schedule the tasks](/docs/en/scheduled-tasks) again, or rerun your earlier `/loop` command.
  * **Unpushed commits and file edits**: To keep future work in a session that [can push to a repository](#limitations), ask Claude to commit and push as you go.
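
To see how much git work exists only on the VM, you could ask Claude to run a check like this sketch before you step away. It assumes the current branch has an upstream, and the function name is hypothetical.

```shell theme={null}
# Hypothetical helper: count work that hasn't reached the remote yet.
# Assumption: the current branch tracks an upstream branch.
report_unpushed_work() {
  # One line per modified, staged, or untracked path.
  changed=$(git status --porcelain | wc -l | tr -d ' ')
  # Commits on this branch that the upstream doesn't have.
  unpushed=$(git rev-list --count '@{upstream}..HEAD') || return 1
  echo "changed paths: $changed, unpushed commits: $unpushed"
}
```

Files that git ignores don't appear in either count.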

## Limitations

Before relying on cloud sessions for a workflow, account for these constraints:

* **Rate limits**: cloud sessions share rate limits with all other Claude and Claude Code usage in your account. Running multiple tasks in parallel uses up those limits proportionally faster
* **Time limits**: commands Claude runs and SessionStart hooks have default timeouts you can change, and a setup script is cached only when it finishes in roughly five minutes. See [Time limits](/docs/en/cloud-environments#time-limits)
* **Platform restrictions**: repository cloning in Anthropic-hosted environments and pull request creation require GitHub. Self-hosted [GitHub Enterprise Server](/docs/en/github-enterprise-server) instances are supported for Team and Enterprise plans. You can send a GitLab, Bitbucket, or other non-GitHub repository to a cloud session as a [local bundle](#send-local-repositories-without-github) by setting `CCR_FORCE_BUNDLE=1`, but the session can't push results back to that remote
  * **Self-hosted environments**: for a repository on another git host, see the [requirements for starting a session with `--environment`](/docs/en/self-hosted-environments-deploy#start-a-session-on-a-repository-outside-github)
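
For a non-GitHub repository, the bundle route can be sketched as below. It assumes you run it from the repository and that `claude --cloud` accepts the task description as its argument. The function name is hypothetical.

```shell theme={null}
# Hypothetical helper: start a cloud session from a local bundle of this repository.
# Assumption: --cloud takes the task text as its argument.
start_cloud_from_bundle() {
  # Prefixing the assignment sets the variable for this command only.
  CCR_FORCE_BUNDLE=1 claude --cloud "$1"
}
```

Setting the variable inline avoids forcing a bundle on later sessions you start from the same shell.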

## Related resources

* [Cloud environments](/docs/en/cloud-environments): configure network access, environment variables, and setup scripts for cloud sessions
* [Projects](/docs/en/claude-projects): one conversation where Claude coordinates parallel cloud sessions on your repositories and reports back
* [Ultrareview](/docs/en/ultrareview): run a deep multi-agent code review in a cloud sandbox
* [Cloud scheduled tasks](/docs/en/routines): automate work on a schedule, through an API call, or in response to GitHub events
* [Hooks configuration](/docs/en/hooks): run scripts at session lifecycle events
* [All settings](/docs/en/settings-reference): all configuration options
* [Security](/docs/en/security): isolation guarantees and data handling
* [Data usage](/docs/en/data-usage): what Anthropic retains from cloud sessions
* [Claude Tag](https://claude.com/docs/claude-tag/overview): an organization-managed @Claude in Slack that runs on the same cloud infrastructure