# Explore the .claude directory
Source: https://code.claude.com/docs/en/claude-directory

This page covers where Claude Code reads CLAUDE.md, settings.json, hooks, skills, commands, subagents, workflows, rules, and auto memory, both in your project's .claude directory and in ~/.claude in your home directory.

`.claude` is a directory where you keep Claude Code configuration, such as instructions, settings, skills, and subagents.

## Explore the directory

The entries in this section cover your project's `.claude` directory, the [`~/.claude` directory](#directory-locations) in your home directory, and related files next to them, such as `CLAUDE.md`. Each entry describes what the file or directory does and, where it applies, when it loads.

**`CLAUDE.md`**

**When it loads**: Loaded into context at session start

Project-specific instructions that shape how Claude works in this repository. Put your conventions, common commands, and architectural context here.

**`.mcp.json`**

**When it loads**: In interactive sessions, MCP servers you've [approved](/docs/en/mcp#project-scope) load when the session begins. Tool schemas are deferred by default and load on demand via [tool search](/docs/en/mcp#scale-with-mcp-tool-search)

Configures Model Context Protocol (MCP) servers that give Claude access to external tools: databases, APIs, browsers, and more. This file holds the project-scoped servers your whole team uses. Personal servers you want to keep to yourself go in `~/.claude.json`.
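
As a minimal sketch of what a team-shared entry might look like, the script below builds the JSON text for one local server. The `mcpServers`, `command`, and `args` layout is an assumption to check against the MCP reference, and `team-db` and its script path are hypothetical.

```python
import json

# Assumption: this key layout is illustrative; confirm it in the MCP reference.
# "team-db" and "./tools/db_mcp_server.py" are hypothetical names.
mcp_config = {
    "mcpServers": {
        "team-db": {
            "command": "python3",
            "args": ["./tools/db_mcp_server.py"],
        }
    }
}

# Serialize to the text you would save as .mcp.json in the project root.
mcp_json = json.dumps(mcp_config, indent=2)
print(mcp_json)
```

Because this file is meant to be committed, keep credentials out of it.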

**`.worktreeinclude`**

**When it loads**: Read when Claude creates a [git worktree](/docs/en/worktrees) via `--worktree`, the `EnterWorktree` tool, or subagent `isolation: worktree`

Lists gitignored files to copy from your main repository into each new worktree. Worktrees are fresh checkouts, so untracked files like `.env` are missing by default. Patterns here use `.gitignore` syntax. Only files that match a pattern and are also gitignored get copied.
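
The two-condition rule can be sketched as a filter. This is a simplified model, not Claude Code's implementation: it swaps in shell-style `fnmatch` globs for full `.gitignore` syntax, and the function name and file list are hypothetical.

```python
from fnmatch import fnmatchcase


def files_to_copy(files, include_patterns, ignored):
    """Hypothetical helper: keep files that match a pattern AND are gitignored."""
    # Assumption: fnmatch globs stand in for .gitignore pattern syntax.
    return [
        path
        for path in files
        if path in ignored and any(fnmatchcase(path, p) for p in include_patterns)
    ]


files = [".env", ".env.local", ".env.example", "build/out.js"]
ignored = {".env", ".env.local", "build/out.js"}  # .env.example is tracked
print(files_to_copy(files, [".env*"], ignored))  # ['.env', '.env.local']
```

Here `.env.example` matches the pattern but isn't gitignored, and `build/out.js` is gitignored but matches no pattern, so neither is copied.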

**`.claude/`**

Project settings, rules, skills, subagents, and other configuration. If you use git, commit most of these files to share them, and keep personal ones such as `settings.local.json` out of your commits.

**`.claude/settings.json`**

**When it loads**: Read at session start. Most edits [apply to the running session](/docs/en/settings#when-edits-take-effect)

Settings that Claude Code applies directly. Permissions control which commands and tools Claude can use; hooks run your scripts at specific points in a session. Unlike CLAUDE.md, which Claude reads as guidance, these settings are enforced by Claude Code regardless of what Claude decides to do.
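
A minimal sketch of a project settings file with one allow rule, one deny rule, and one hook might look like the following. The rule strings, the `deny` key, and the `PostToolUse` hook layout are assumptions to verify against the permissions and hooks references, and `./scripts/format.sh` is a hypothetical script.

```python
import json

# Assumption: rule syntax and hook layout are illustrative; check the references.
settings = {
    "permissions": {
        "allow": ["Bash(npm test)"],
        "deny": ["Read(./.env)"],
    },
    "hooks": {
        "PostToolUse": [
            {
                "matcher": "Edit|Write",
                # Hypothetical script to run after file edits.
                "hooks": [{"type": "command", "command": "./scripts/format.sh"}],
            }
        ]
    },
}

# The text you would save as .claude/settings.json.
settings_json = json.dumps(settings, indent=2)
print(settings_json)
```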

This file ranks above `~/.claude/settings.json` and below `.claude/settings.local.json`, the `--settings` flag, and managed settings in [settings precedence](/docs/en/settings#settings-precedence). For most single-value keys, such as `model`, Claude Code uses the highest-ranked value. Most lists, such as `permissions.allow`, [merge across files](/docs/en/settings#lists-merge-instead-of-overriding).

**`.claude/settings.local.json`**

**When it loads**: Read at session start. Most edits [apply to the running session](/docs/en/settings#when-edits-take-effect)

Your personal settings for this project, in the same JSON format as `settings.json`. The file is gitignored when Claude Code saves a setting to it.

This file ranks above `.claude/settings.json` and below the `--settings` flag and managed settings in [settings precedence](/docs/en/settings#settings-precedence). For most single-value keys, such as `model`, Claude Code uses the highest-ranked value. Most lists, such as `permissions.allow`, [merge across files](/docs/en/settings#lists-merge-instead-of-overriding).
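
The precedence behavior can be modeled roughly as follows: most single values come from the highest-ranked file, and most lists combine. This is a sketch, not Claude Code's merge code. It covers only `model` and `permissions.allow`; `merge`, the model names, and the rule strings are hypothetical.

```python
def merge(higher, lower):
    """Hypothetical model of precedence: scalars override, lists combine."""
    result = dict(lower)
    for key, value in higher.items():
        old = result.get(key)
        if isinstance(value, dict) and isinstance(old, dict):
            # Recurse to reach permissions.allow.
            result[key] = merge(value, old)
        elif isinstance(value, list) and isinstance(old, list):
            # Lists such as permissions.allow merge across files.
            result[key] = old + value
        else:
            result[key] = value
    return result


# Hypothetical contents of the three files.
user = {"model": "model-a", "permissions": {"allow": ["Bash(git status)"]}}
project = {"permissions": {"allow": ["Bash(npm test)"]}}
local = {"model": "model-b"}

# Apply the files from lowest to highest rank.
effective = {}
for layer in (user, project, local):
    effective = merge(layer, effective)

print(effective["model"])  # model-b
print(effective["permissions"]["allow"])  # ['Bash(git status)', 'Bash(npm test)']
```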

**`.claude/rules/`**

**When it loads**: Rules without `paths:` frontmatter load at session start. Rules with `paths:` load [on demand](/docs/en/memory#path-specific-rules) for matching files

Project instructions split into topic files. Like CLAUDE.md, rules are guidance that Claude Code doesn't enforce. For enforced behavior use [hooks](/docs/en/hooks) or [permissions](/docs/en/permissions).
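
To illustrate the difference between the two kinds of rule, this sketch defines one rule with `paths:` frontmatter and one without, then models when each loads. The rule text, the glob, and both helpers are hypothetical, and `fnmatch` plus a small regex stand in for real glob and YAML handling.

```python
import re
from fnmatch import fnmatchcase

# Hypothetical rule files.
API_RULE = """\
---
paths:
  - "src/api/*.ts"
---
Validate request bodies before using them.
"""
STYLE_RULE = "Prefer early returns.\n"


def path_globs(text):
    """Return quoted list items from the frontmatter (simplified, not real YAML)."""
    if not text.startswith("---\n"):
        return []
    frontmatter = text.split("---\n")[1]
    return re.findall(r'^\s*- "(.+)"$', frontmatter, flags=re.MULTILINE)


def is_loaded(text, files):
    """Rules without paths always load; others need a matching file."""
    globs = path_globs(text)
    # Assumption: fnmatch approximates the glob matching.
    return not globs or any(fnmatchcase(f, g) for f in files for g in globs)


print(is_loaded(STYLE_RULE, []))  # True
print(is_loaded(API_RULE, ["README.md"]))  # False
print(is_loaded(API_RULE, ["src/api/users.ts"]))  # True
```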

**`.claude/skills/`**

**When it loads**: Invoked with `/skill-name` or when Claude matches the task to a skill

Each skill is a folder with a `SKILL.md` file plus any supporting files it needs. By default, both you and Claude can invoke a skill. Use [frontmatter](/docs/en/skills#frontmatter-reference) to control that: `disable-model-invocation: true` so Claude can't invoke a skill like `/deploy` on its own, or `user-invocable: false` so only Claude can invoke the skill.
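
As a rough sketch, the script below renders a `SKILL.md` for a user-only `/deploy` skill and models how the two frontmatter switches decide who can invoke it. The helper names, description, and skill body are hypothetical.

```python
import json


def render_skill(fields, body):
    """Hypothetical helper: build SKILL.md text from frontmatter and a body."""
    # JSON-encoded strings and booleans are also valid YAML scalars.
    lines = [f"{key}: {json.dumps(value)}" for key, value in fields.items()]
    return "---\n" + "\n".join(lines) + "\n---\n" + body


def invokers(fields):
    """Hypothetical model: both can invoke by default; each switch removes one."""
    allowed = {"user", "claude"}
    if fields.get("disable-model-invocation") is True:
        allowed.discard("claude")
    if fields.get("user-invocable") is False:
        allowed.discard("user")
    return sorted(allowed)


deploy = {
    "name": "deploy",
    "description": "Deploy the current branch",  # hypothetical text
    "disable-model-invocation": True,
}
skill_md = render_skill(deploy, "Run the tests, then deploy.\n")
print(skill_md)
print(invokers(deploy))  # ['user']
```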

**`.claude/commands/`**

**When it loads**: Invoked with `/command-name` or when Claude matches the task to a command

Holds single-file commands: a prompt saved as `.claude/commands/deploy.md` runs as `/deploy`. For a new command, use a [skill](#ce-skills), which can bundle reference docs, templates, or scripts alongside the prompt.
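
The filename-to-command mapping can be sketched as below. The example works in a throwaway directory and uses a hypothetical `list_commands` helper and prompt text.

```python
import tempfile
from pathlib import Path


def list_commands(project_root):
    """Hypothetical helper: map .claude/commands/<name>.md to /<name>."""
    commands_dir = project_root / ".claude" / "commands"
    return sorted(f"/{path.stem}" for path in commands_dir.glob("*.md"))


with tempfile.TemporaryDirectory() as tmp:
    root = Path(tmp)
    commands_dir = root / ".claude" / "commands"
    commands_dir.mkdir(parents=True)
    (commands_dir / "deploy.md").write_text("Deploy the app.\n", encoding="utf-8")
    commands = list_commands(root)

print(commands)  # ['/deploy']
```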

**`.claude/output-styles/`**

**When it loads**: Read at startup in the terminal, so restart Claude Code after you add or edit a style

Each Markdown file defines an [output style](/docs/en/output-styles#how-output-styles-work), a set of instructions that adjusts how Claude works. To share a style, such as a review mode, with everyone on the project, commit it here. See [`~/.claude/output-styles/`](#ce-global-output-styles) for how to select one.

**`.claude/agents/`**

**When it loads**: Each subagent runs in its own context window when you or Claude invoke it

Each Markdown file with `name` and `description` frontmatter defines a subagent with its own system prompt, tool access, and optionally its own model. Useful for parallel work or isolated tasks.
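
A minimal sketch of such a file, with a check for the two required fields, might look like this. The `code-reviewer` agent, its tool list, and `split_agent` are hypothetical, and the sketch assumes flat `key: value` frontmatter with the Markdown body as the system prompt.

```python
# Hypothetical contents of .claude/agents/code-reviewer.md
AGENT = """\
---
name: code-reviewer
description: Reviews changed files for bugs and style problems
tools: Read, Grep, Glob
---
You are a code reviewer. Report problems without editing files.
"""


def split_agent(text):
    """Hypothetical helper: return (frontmatter fields, prompt body)."""
    _, frontmatter, prompt = text.split("---\n", 2)
    # Assumption: flat "key: value" lines only, not full YAML.
    fields = dict(line.split(": ", 1) for line in frontmatter.splitlines())
    missing = {"name", "description"} - set(fields)
    if missing:
        raise ValueError(f"missing fields: {sorted(missing)}")
    return fields, prompt.strip()


fields, prompt = split_agent(AGENT)
print(fields["name"])  # code-reviewer
```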

**`.claude/workflows/`**

**When it loads**: Loaded at startup when [workflows are on](/docs/en/workflows). Each saved workflow runs as a `/<name>` command

Each `.js` file is a [dynamic workflow](/docs/en/workflows): a script the runtime executes to spawn and coordinate many subagents. To add one, have Claude write a workflow, then run `/workflows` in the session and save it here.

**`.claude/agent-memory/`**

**When it loads**: First 200 lines of a subagent's `MEMORY.md`, capped at 25KB, loaded into its system prompt when the subagent runs

Subagents with [`memory: project`](/docs/en/sub-agents#enable-persistent-memory) in their frontmatter get a dedicated memory directory here while [auto memory](/docs/en/memory#auto-memory) is on. Each subagent reads and writes its own `MEMORY.md`, separate from your main session's auto memory in `~/.claude/projects/`.

**`.claude/agent-memory/<agent-name>/MEMORY.md`**

**When it loads**: First 200 lines, capped at 25KB, loaded into the subagent's system prompt when the subagent runs

An index of the notes the subagent has saved. The subagent creates and updates this file itself, in the same format as your main [auto memory](/docs/en/memory#storage-location) index.

**`~/.claude.json`**

**When it loads**: Read at session start for your preferences and MCP servers. Claude Code writes back to it when you change a [global config option](/docs/en/settings-reference#global-config-settings) in `/config` or trust a project folder

Holds account details, per-project trust decisions, your personal MCP servers, and UI toggles.

**`~/.claude/`**

The global counterpart to your project [`.claude/`](#ce-dot-claude) directory. Configuration files in this directory apply to you in every project on this machine.

**`~/.claude/CLAUDE.md`**

**When it loads**: Loaded at session start in every project on this machine

Your global instruction file, loaded alongside the project CLAUDE.md. If the two conflict, Claude may follow either one. Limit this file to preferences that apply everywhere, such as response style, commit format, and personal conventions.

**`~/.claude/settings.json`**

**When it loads**: Read at session start. Most edits [apply to the running session](/docs/en/settings#when-edits-take-effect)

Same format as project `settings.json`: permissions, hooks, model, and environment variables. Put settings here that you want in every project, like allow rules, a preferred model, or a notification hook.

This file ranks below the project's settings files, the `--settings` flag, and managed settings in [settings precedence](/docs/en/settings#settings-precedence). For most single-value keys, such as `model`, Claude Code uses the highest-ranked value. Most lists, such as `permissions.allow`, [merge across files](/docs/en/settings#lists-merge-instead-of-overriding).

**`~/.claude/keybindings.json`**

**When it loads**: Read at session start and hot-reloaded when you edit the file

Rebind keyboard shortcuts in the interactive CLI. Run `/keybindings` in a session to create or open this file. Check the [reserved shortcuts](/docs/en/keybindings#reserved-shortcuts) before you pick a key.

**`~/.claude/themes/`**

**When it loads**: Read at session start and [hot-reloaded](/docs/en/terminal-config#create-a-custom-theme) when files change. Listed in `/theme`

Each `.json` file defines a custom color theme: a built-in `base` preset plus an `overrides` map of color tokens. Run `/theme` in a session to create one, or write the JSON yourself. Selecting a custom theme stores `custom:<slug>` as your theme preference.
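
The `base` plus `overrides` structure can be sketched as a map lookup in which overrides win. The colors and filename are hypothetical, and the slug is the filename without its `.json` extension.

```python
import json
from pathlib import PurePosixPath

# Hypothetical color values for two tokens of the dark preset.
PRESETS = {"dark": {"success": "#00aa00", "error": "#cc0000"}}

theme_path = PurePosixPath("~/.claude/themes/soft-dark.json")  # hypothetical
theme = json.loads('{"base": "dark", "overrides": {"error": "#ff5555"}}')

# Start from the base preset, then let each override replace its token.
colors = {**PRESETS[theme["base"]], **theme["overrides"]}

# The slug is the filename without ".json".
preference = f"custom:{theme_path.stem}"

print(colors)  # {'success': '#00aa00', 'error': '#ff5555'}
print(preference)  # custom:soft-dark
```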

**`~/.claude/projects/`**

**When it loads**: The current project's `memory/MEMORY.md` loads at session start while auto memory is on. The topic files it lists are read on demand

Holds [auto memory](/docs/en/memory#auto-memory), the notes Claude saves across sessions: your role and preferences, corrections you give it, project decisions, and where to find information outside the project. Each project gets its own memory directory keyed by the repository path.

**`~/.claude/projects/<project>/memory/MEMORY.md`**

**When it loads**: First 200 lines, capped at 25KB, loaded at session start while [auto memory](/docs/en/memory#auto-memory) is on

An index pointing to topic files for detail. Claude creates and updates this file as it works. You can edit or delete it.

**`~/.claude/projects/<project>/memory/user_role.md`**

**When it loads**: Claude reads this when a related task comes up

An example of a topic file. Claude saves each memory in its own topic file, picks the filename, and lists it in `MEMORY.md`.

**`~/.claude/rules/`**

**When it loads**: Rules without `paths:` frontmatter load at session start. Rules with `paths:` load [on demand](/docs/en/memory#path-specific-rules) for matching files

Same format as project [`.claude/rules/`](#ce-rules), applied to every project on this machine. Use this for conventions you want across all your work, like personal code style or commit message format.

**`~/.claude/skills/`**

**When it loads**: Invoked with `/skill-name` or when Claude matches the task to a skill

Skills you built for yourself, available in all your projects on this machine. Same format as project [`.claude/skills/`](#ce-skills).

**`~/.claude/commands/`**

**When it loads**: Invoked with `/command-name` or when Claude matches the task to a command

Same format as project [`.claude/commands/`](#ce-commands), available in all your projects on this machine.

**`~/.claude/output-styles/`**

**When it loads**: Read at startup in the terminal, so restart Claude Code after you add or edit a style

Each Markdown file defines an [output style](/docs/en/output-styles#how-output-styles-work), a set of instructions that adjusts how Claude works. Use a style to adapt Claude Code for uses beyond coding, or to add teaching or review modes.

Select a built-in or custom style with `/output-style` or `/config` in a session, or with the `outputStyle` key in settings. Styles here are available in every project on this machine. If a project style has the same name, Claude Code uses the project's style.
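
The name-collision rule can be modeled as below. This sketch assumes a style's name is its filename without the extension, which ignores any `name` set in frontmatter; the filenames and `resolve_by_name` are hypothetical.

```python
from pathlib import PurePosixPath


def resolve_by_name(global_files, project_files):
    """Hypothetical model: a project file replaces a global file of the same name."""
    # Assumption: the name is the filename without its extension.
    resolved = {PurePosixPath(p).stem: p for p in global_files}
    resolved.update({PurePosixPath(p).stem: p for p in project_files})
    return resolved


styles = resolve_by_name(
    ["~/.claude/output-styles/review.md", "~/.claude/output-styles/teach.md"],
    [".claude/output-styles/review.md"],
)
print(styles["review"])  # .claude/output-styles/review.md
print(styles["teach"])  # ~/.claude/output-styles/teach.md
```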

**`~/.claude/agents/`**

**When it loads**: Each subagent runs in its own context window when you or Claude invoke it

Subagents defined here are available across all your projects on this machine. Same format as project [`.claude/agents/`](#ce-agents).

**`~/.claude/workflows/`**

**When it loads**: Loaded at startup when [workflows are on](/docs/en/workflows). Each saved workflow runs as a `/<name>` command

Workflow scripts saved here are available across all your projects on this machine. A project workflow with the same name in `.claude/workflows/` takes precedence.

**`~/.claude/agent-memory/`**

**When it loads**: First 200 lines of a subagent's `MEMORY.md`, capped at 25KB, loaded into its system prompt when the subagent runs

Subagents with `memory: user` in their frontmatter store knowledge here while [auto memory](/docs/en/memory#auto-memory) is on. That knowledge persists across all projects. For project-scoped subagent memory, see [`.claude/agent-memory/`](#ce-agent-memory).

## What's not shown

The entries above focus on files you author and edit. A few related files aren't listed there:

| File | Location | Purpose |
| - | - | - |
| `managed-settings.json` | System-level, varies by OS | Enterprise-enforced settings that your own settings files and `--settings` values can't override, apart from [narrow exceptions](/docs/en/settings#exceptions-to-managed-settings-precedence). See [where to save the file](/docs/en/managed-settings#deploy-a-managed-settings-file) and [which managed source Claude Code uses](/docs/en/managed-settings#precedence-within-the-managed-tier). |
| `CLAUDE.local.md` | Project root | Your private preferences for this project, loaded alongside CLAUDE.md. Create it manually and add it to `.gitignore`. |
| `AGENTS.md` | Project root, `.claude/`, or any directory | Project instructions you write for AI coding agents. Claude Code can [load it](/docs/en/memory#agents-md) in place of a `CLAUDE.md`. |
| Installed plugins | `~/.claude/plugins` | Cloned marketplaces, installed plugin versions, the `installed_plugins.json` install record, and per-plugin data, managed by `claude plugin` commands. Plugins [synced from your claude.ai account](/docs/en/plugins/loading#synced-plugins) download into `~/.claude/plugins/synced/`. For a plugin installed from a marketplace [`command` source](/docs/en/plugins/marketplace-reference#command-plugin-source) in link mode, Claude Code stores links here instead of a copy, and the plugin's files stay in the directory the command prints. A `command` source requires Claude Code v2.1.229 or later. A plugin listed by relative path in a marketplace you added from a local path also [loads in place](/docs/en/plugins/loading#find-plugins-on-disk) from its source directory rather than from a cache copy. See [plugin caching](/docs/en/plugins/loading#find-plugins-on-disk) for how orphaned versions are cleaned up. |

`~/.claude` also holds data Claude Code writes as you work: transcripts, prompt history, file snapshots, caches, and logs. See [application data](#application-data) below.

## Directory locations

A `.claude` directory applies to one project or to all your projects, depending on where you put it:

* **In a project**: `.claude/` applies to [that project](/docs/en/settings#where-settings-live). If you use git, commit [most of its files](#file-reference) to share them.
* **In your home directory**: `~/.claude` applies to all your projects on this machine. On Windows, the path is `%USERPROFILE%\.claude`.

To keep your personal settings, session history, and plugins in a directory other than `~/.claude`, set the [`CLAUDE_CONFIG_DIR`](/docs/en/env-vars) environment variable.
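
If a script of yours needs to find this directory, a minimal sketch might check the variable first and fall back to the home directory. `config_dir` is a hypothetical helper.

```python
import os
from pathlib import Path


def config_dir(env, home):
    """Hypothetical helper: prefer CLAUDE_CONFIG_DIR, else <home>/.claude."""
    override = env.get("CLAUDE_CONFIG_DIR")
    return Path(override) if override else home / ".claude"


# Print where the user settings file would be for the current environment.
print(config_dir(os.environ, Path.home()) / "settings.json")
```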

## Choose the right file

Different kinds of customization live in different files. The following table shows where common changes belong:

| You want to | Edit | Scope | Reference |
| :- | :- | :- | :- |
| Give Claude project context and conventions | `CLAUDE.md` | project or global | [Memory](/docs/en/memory) |
| Allow or block specific tool calls | `settings.json` `permissions` or `hooks` | project or global | [Permissions](/docs/en/permissions), [Hooks](/docs/en/hooks) |
| Run a script before or after tool calls | `settings.json` `hooks` | project or global | [Hooks](/docs/en/hooks) |
| Set environment variables for the session | `settings.json` `env` | project or global | [Settings](/docs/en/settings-reference#env) |
| Keep personal overrides out of git | `settings.local.json` | project only | [Settings scopes](/docs/en/settings#where-settings-live) |
| Add a prompt or capability you invoke with `/name` | `skills/<name>/SKILL.md` | project or global | [Skills](/docs/en/skills) |
| Define a specialized subagent with its own tools | `agents/*.md` | project or global | [Subagents](/docs/en/sub-agents) |
| Orchestrate many subagents from a script | `workflows/*.js` | project or global | [Dynamic workflows](/docs/en/workflows) |
| Connect external tools over MCP | `.mcp.json` | project only | [MCP](/docs/en/mcp) |
| Change how Claude formats responses | `output-styles/*.md` | project or global | [Output styles](/docs/en/output-styles) |

## File reference

This table summarizes the files described in [Explore the directory](#explore-the-directory). Project-scope files live in your repo under `.claude/` (or at the root for `CLAUDE.md`, `.mcp.json`, and `.worktreeinclude`). Global-scope files live in `~/.claude/` (or directly in your home directory for `~/.claude.json`) and apply across all projects.

> [!NOTE]
>
> Several things can override what you put in these files:
>
> * [Managed settings](/docs/en/server-managed-settings) deployed by your organization take precedence over every settings file and `--settings` value, apart from the [exceptions under Settings precedence](/docs/en/settings#exceptions-to-managed-settings-precedence)
> * CLI flags like `--permission-mode` or `--settings` override `settings.json` for that session
> * Some environment variables take precedence over their equivalent setting, but this varies: check the [environment variables reference](/docs/en/env-vars) for each one
>
> See [settings precedence](/docs/en/settings#settings-precedence) for the full order.

| File | Scope | Commit | What it does | Reference |
| - | - | - | - | - |
| [`CLAUDE.md`](#ce-claude-md) | Project and global | ✓ | Instructions loaded every session | [Memory](/docs/en/memory) |
| [`rules/*.md`](#ce-rules) | Project and global | ✓ | Topic-scoped instructions, optionally path-gated | [Rules](/docs/en/memory#organize-rules-with-claude/rules/) |
| [`settings.json`](#ce-settings-json) | Project and global | ✓ | Permissions, hooks, env vars, model defaults | [Settings](/docs/en/settings) |
| [`settings.local.json`](#ce-settings-local-json) | Project only | | Your personal overrides, gitignored when Claude Code saves a setting to it | [Settings scopes](/docs/en/settings#where-settings-live) |
| [`.mcp.json`](#ce-mcp-json) | Project only | ✓ | Team-shared MCP servers | [MCP scopes](/docs/en/mcp#mcp-installation-scopes) |
| [`.worktreeinclude`](#ce-worktreeinclude) | Project only | ✓ | Gitignored files to copy into new worktrees | [Worktrees](/docs/en/worktrees#copy-gitignored-files-into-worktrees) |
| [`skills/<name>/SKILL.md`](#ce-skills) | Project and global | ✓ | Reusable prompts invoked with `/name` or auto-invoked | [Skills](/docs/en/skills) |
| [`commands/*.md`](#ce-commands) | Project and global | ✓ | Single-file prompts; same mechanism as skills | [Skills](/docs/en/skills) |
| [`output-styles/*.md`](#ce-output-styles) | Project and global | ✓ | Custom instruction sets that adjust how Claude works | [Output styles](/docs/en/output-styles) |
| [`agents/*.md`](#ce-agents) | Project and global | ✓ | Subagent definitions with their own prompt and tools | [Subagents](/docs/en/sub-agents) |
| [`workflows/*.js`](#ce-workflows) | Project and global | ✓ | Dynamic workflow scripts written by Claude and saved from `/workflows`; each saved workflow runs as a `/<name>` command | [Dynamic workflows](/docs/en/workflows) |
| [`agent-memory/<name>/`](#ce-agent-memory) | Project and global | ✓ | Persistent memory for subagents | [Persistent memory](/docs/en/sub-agents#enable-persistent-memory) |
| [`~/.claude.json`](#ce-claude-json) | Global only | | App state, account details, UI toggles, personal MCP servers. If it's missing, Claude Code creates it when you start a session or run a subcommand such as `claude auth status`, but not for `--version` or `--help`. | [Global config](/docs/en/settings-reference#global-config-settings) |
| [`projects/<project>/memory/`](#ce-global-projects) | Global only | | Auto memory: Claude's notes to itself across sessions | [Auto memory](/docs/en/memory#auto-memory) |
| [`keybindings.json`](#ce-keybindings) | Global only | | Custom keyboard shortcuts | [Keybindings](/docs/en/keybindings) |
| [`themes/*.json`](#ce-themes) | Global only | | Custom color themes | [Custom themes](/docs/en/terminal-config#create-a-custom-theme) |

## Frontmatter fields by file

Skills, command files, subagents, output styles, and rules read their configuration from YAML [frontmatter](/docs/en/glossary#frontmatter) at the top of the file, and each accepts its own set of fields. This table lists the field names for each file and links to the reference that describes them.

| File | Frontmatter fields | Reference |
| - | - | - |
| `skills/<name>/SKILL.md` | `name`, `description`, `when_to_use`, `argument-hint`, `arguments`, `disable-model-invocation`, `user-invocable`, `allowed-tools`, `disallowed-tools`, `model`, `effort`, `context`, `agent`, `background`, `hooks`, `paths`, `shell`, `metadata`, `license`, `compatibility` | [Skill frontmatter](/docs/en/skills#frontmatter-reference) |
| `commands/*.md` | The skill fields except `name` and `paths` | [Skill frontmatter](/docs/en/skills#frontmatter-reference) |
| `agents/*.md` | `name`, `description`, `tools`, `disallowedTools`, `model`, `permissionMode`, `maxTurns`, `autoCompactWindow`, `skills`, `mcpServers`, `hooks`, `memory`, `background`, `effort`, `isolation`, `color`, `initialPrompt`, `omitClaudeMd`, `experimental` | [Subagent frontmatter](/docs/en/sub-agents#supported-frontmatter-fields) |
| `output-styles/*.md` | `name`, `description`, `keep-coding-instructions`, `force-for-plugin` | [Output style frontmatter](/docs/en/output-styles#frontmatter) |
| `rules/*.md` | `paths` | [Rule frontmatter](/docs/en/memory#rules-frontmatter-reference) |

Agents shipped in a [plugin](/docs/en/plugins/components#agents) honor a subset of the subagent fields.
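
Because the field sets differ, a small lint check can catch a key used in the wrong file type. This sketch copies some of the field lists from the table; `unknown_fields` is a hypothetical helper, not a Claude Code feature, and the lists may change between versions.

```python
SKILL_FIELDS = {
    "name", "description", "when_to_use", "argument-hint", "arguments",
    "disable-model-invocation", "user-invocable", "allowed-tools",
    "disallowed-tools", "model", "effort", "context", "agent", "background",
    "hooks", "paths", "shell", "metadata", "license", "compatibility",
}

ALLOWED = {
    "skill": SKILL_FIELDS,
    # Command files accept the skill fields except name and paths.
    "command": SKILL_FIELDS - {"name", "paths"},
    "output-style": {
        "name", "description", "keep-coding-instructions", "force-for-plugin",
    },
    "rule": {"paths"},
}


def unknown_fields(kind, keys):
    """Hypothetical lint: return keys the table doesn't list for this file type."""
    return sorted(set(keys) - ALLOWED[kind])


print(unknown_fields("command", ["description", "paths"]))  # ['paths']
print(unknown_fields("skill", ["name", "disallowedTools"]))  # ['disallowedTools']
```

The second call shows an easy mistake: skills use `disallowed-tools`, while subagents use `disallowedTools`.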

## Troubleshoot configuration

If a setting, hook, or file isn't taking effect, see [Debug your configuration](/docs/en/debug-your-config) for the inspection commands and a symptom-first lookup table.

## Application data

Beyond the config you author, `~/.claude` holds data Claude Code writes during sessions. These files are plaintext. Anything that passes through a tool is written to a transcript on disk: file contents, command output, pasted text.

The transcript can also hold what Claude Code sends the model with your messages:

* The system prompt
* Tool definitions
* Request parameters
* The instruction files it loaded, such as CLAUDE.md

### Cleaned up automatically

Claude Code deletes the files in the paths below once they're older than [`cleanupPeriodDays`](/docs/en/settings-reference#cleanupperioddays), as long as it can safely determine the retention period. The default is 30 days and the minimum is 1; setting `0` fails with a validation error. The same age cutoff applies to automatic removal of [orphaned worktrees](/docs/en/worktrees#clean-up-subagent-and-background-session-worktrees).

| Path under `~/.claude/` | Contents |
| - | - |
| `projects/<project>/<session>.jsonl` | Conversation transcript: messages, tool calls, and tool results, plus the system prompt, tool definitions, and parameters of the requests Claude Code sent the model |
| `projects/<project>/<session>.orphaned-<timestamp>-<suffix>.jsonl`, `projects/<project>/<session>.jsonl.superseded-<timestamp>` | A previous transcript for the session that Claude Code set aside instead of overwriting or deleting it. It doesn't appear in the session picker |
| `projects/<project>/<session>/subagents/` | [Subagent](/docs/en/sub-agents) transcripts in the same format as the session transcript, removed with the parent session transcript when it ages out |
| `projects/<project>/<session>/tool-results/` | Large tool outputs spilled to separate files, your messages that were too long to send in full, and full-size copies of [images that MCP tools return](/docs/en/mcp#images-in-tool-results) |
| `projects/<project>/<session>/mcp-tasks/` | What a resumed session needs to follow its running [MCP tasks](/docs/en/mcp#mcp-tasks-that-run-on-the-server) again, and the results of finished tasks that Claude hasn't read yet |
| `projects/<project>.<hash>/connector-downloads/` | Files Claude [saved from a connector](https://support.claude.com/en/articles/18534325-send-files-to-connected-apps-and-save-files-from-them#h_4c5bd074f6) |
| `file-history/<session>/` | Pre-edit snapshots of files Claude changed, used for [checkpoint restore](/docs/en/checkpointing), and on v2.1.359 or later, copies of some gitignored `.env` files from [removed worktrees](/docs/en/worktrees#clean-up-worktrees) |
| `plans/` | Plan files written during [plan mode](/docs/en/permission-modes#analyze-before-you-edit-with-plan-mode) |
| `debug/` | Per-session debug logs, written while debug logging is on, such as when you start with [`--debug`](/docs/en/cli-reference#cli-flags) or run `/debug` |
| `child-logs/` | Per-session logs from [`claude remote-control`](/docs/en/remote-control#start-a-remote-control-session). This directory stays in `~/.claude` if you set the [`CLAUDE_CONFIG_DIR`](/docs/en/env-vars) variable. |
| `paste-cache/` | Contents of large pastes |
| `image-cache/<session>/` | Attached images saved by Claude Code v2.1.274 and earlier. Later versions save pasted and attached images in a per-session `images/` directory under the temp directory that [`CLAUDE_CODE_TMPDIR`](/docs/en/env-vars) controls. The sweep removes other sessions' leftover directories in `image-cache/` without waiting for the `cleanupPeriodDays` cutoff. |
| `uploads/<session>/` | Files you attach from the web or mobile app, and photos you attach from the mobile app, when messaging a [Remote Control](/docs/en/remote-control) session. An attachment to a [cloud session](/docs/en/claude-code-on-the-web) is saved in that session's own cloud environment instead, not on your machine. |
| `dev-mods/<session>/` | [Mods that Claude wrote](/docs/en/plugins/mods/create#ask-claude-for-a-mod) during the session |
| `session-env/` | Per-session environment metadata |
| `tasks/` | Task lists written by the task tools, one directory per list |
| `shell-snapshots/` | Aliases, functions, and shell options applied by the [Bash tool](/docs/en/tools-reference#bash-tool-behavior) to each command. Removed on clean exit. The sweep clears any left after a crash. |
| `backups/` | Earlier versions of `~/.claude.json`, copied when Claude Code rewrites the file. Claude Code keeps the five newest copies, plus a copy of any version it couldn't parse. Past the age cutoff, the last copy that holds your configuration is deleted too. If the current file parses, holds your configuration, and is under 8 MiB, you're left with a new copy of it. |
| `feedback-bundles/` | Redacted transcript archives written by `/feedback` on third-party providers or when no Anthropic credentials are configured, for sending to your Anthropic account team |
| `feedback/drafts/` | Unsent drafts from [Claude-drafted feedback](/docs/en/tools-reference#sendfeedback-tool-behavior), a feature that has since been removed. Swept after `cleanupPeriodDays` or 30 days, whichever is shorter. |
| `usage-data/` | `report.html` and timestamped report copies written by [`/insights`](/docs/en/costs#analyze-your-usage-patterns), plus cached per-session analysis data used to build them |
| `skills/.trash/`, `plugins/.trash/` | [Skills](/docs/en/skills#how-synced-skills-behave) and [plugins](/docs/en/plugins/loading#synced-plugins) that the claude.ai sync removed, such as after you turn one off on claude.ai or stop syncing. Recover them here. Claude Code can delete a folder before the age cutoff when it's over 7 days old and has three newer copies, or when `.trash/` holds over 1,024 folders |
| `plugins/installed_plugins.set-aside.<date>.<hash>.json`, `plugins/installed_plugins.unreadable.<date>.<hash>.kept` | Dated copies Claude Code makes before rewriting [`installed_plugins.json`](/docs/en/plugins/loading#find-plugins-on-disk): install records it dropped, and the contents of a file it couldn't read. |
| `plugins/data/.set-aside/` | Data directories of plugins from a marketplace that your organization replaced with one of the same name. Their age counts from the day Claude Code moved them, and a shorter `cleanupPeriodDays` in project settings doesn't apply. To keep one, move it somewhere else before the sweep deletes it. |
| `plugins/mcpb/` | The files Claude Code extracted from the [MCP bundles](/docs/en/plugins/components#include-a-packaged-mcpb-server) that plugins declare. A bundle's age counts from the last session that used it. |
| `todos/`, `statsig/`, `logs/` | Legacy directories that Claude Code no longer writes to. |

On v2.1.361 or later, Claude Code also deletes the files that [`/copy`](/docs/en/commands) saves in Claude Code's [temp directory](#session-scratchpad-directory) once they're older than `cleanupPeriodDays`. To keep a saved file such as `response.md`, move it out of the temp directory.
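
To preview which files in a directory have passed the age cutoff, you can run a read-only check like the sketch below. It assumes age is measured by modification time and ignores the per-path exceptions in the table; `expired_files` and the sample filenames are hypothetical.

```python
import os
import tempfile
import time
from pathlib import Path

SECONDS_PER_DAY = 86_400


def expired_files(root, days=30):
    """Hypothetical preview: list files older than `days`. Deletes nothing."""
    if days < 1:
        raise ValueError("cleanupPeriodDays must be at least 1")
    cutoff = time.time() - days * SECONDS_PER_DAY
    # Assumption: age is based on modification time.
    return sorted(
        path for path in root.rglob("*")
        if path.is_file() and path.stat().st_mtime < cutoff
    )


with tempfile.TemporaryDirectory() as tmp:
    root = Path(tmp)
    (root / "new.jsonl").touch()
    (root / "old.jsonl").touch()
    # Backdate one file by 45 days.
    stamp = time.time() - 45 * SECONDS_PER_DAY
    os.utime(root / "old.jsonl", (stamp, stamp))
    names = [path.name for path in expired_files(root)]

print(names)  # ['old.jsonl']
```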

Session files in `sessions/`, scratch directories in `seed-admin/`, auto memory, and Claude Desktop and Cowork transcripts each follow their own retention rule:

* **`sessions/`**: contains small files for each running session, including one used to detect concurrent sessions and crashes. Claude Code removes each file when its session exits and can clear crash leftovers when a later session starts.

  Claude Code can't tell from these files whether a session on another machine or in another container is running. If you share `~/.claude` between several machines or containers, a running session can be missing from [`claude agents --json`](/docs/en/agent-view#list-sessions-as-json).
* **`seed-admin/`**: scratch git directories Claude Code makes while packaging your repository for an [ultrareview](/docs/en/ultrareview) or a [cloud session upload](/docs/en/claude-code-on-the-web#send-local-repositories-without-github). When an upload ends, or in a later session if it was interrupted, Claude Code removes that upload's directory and leaves `seed-admin/` in place.
* **Auto memory**: the sweep doesn't delete the memory files in a project's [auto memory](/docs/en/memory#auto-memory) directory, `projects/<project>/memory/`. Claude Code removes that directory only if it has been empty for the whole retention period. Before v2.1.228, the sweep treated folders inside the memory directory as session data and could delete old files beneath it.
* **Claude Desktop and Cowork transcripts**: see [Code tab transcript retention](#code-tab-transcript-retention) and [Cowork transcript retention](#cowork-transcript-retention).

Claude Code skips the age-based sweep in these cases:

* **Bare mode**: when you run `claude -p` with [`--bare`](/docs/en/headless#start-faster-with-bare-mode), Claude Code doesn't run the sweep in that session.
* **Paused sweep**: if Claude Code can't safely determine the retention period, it pauses the sweep; the [`retention_sweep` event](/docs/en/monitoring-usage#retention-sweep-event) reports why. When the cause is a settings file that can't be read or parsed, or settings errors with `cleanupPeriodDays` or `desktopSessionCleanupPeriodDays` set, `/status` shows a warning until you fix the cause.

When [managed settings](/docs/en/managed-settings) provide `cleanupPeriodDays`, Claude Code runs the sweep at the managed value even when a lower-priority settings file has errors.

To check that the machines in your organization run the sweep with the retention period you set, see [Check the retention sweep](/docs/en/monitoring-usage#check-the-retention-sweep).

#### Code tab transcript retention

By default, Claude Code keeps transcripts of sessions you started or last continued in Claude Desktop's [Code tab](/docs/en/desktop), regardless of their age. To set a limit, see the [`desktopSessionCleanupPeriodDays`](/docs/en/settings-reference#desktopsessioncleanupperioddays) setting and its version requirement.

When your organization's configuration requires it, Claude Code ignores any limit you set and deletes these transcripts after `cleanupPeriodDays`. For example, this happens when:

* `cleanupPeriodDays` from [managed settings](/docs/en/managed-settings#where-each-mechanism-stores-the-policy) is in effect
* The [HIPAA configuration applies to your sessions](/docs/en/hipaa-setup#check-how-developers-sign-in-and-connect)
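
A minimal sketch of which retention period applies to a Code tab transcript. The `code_tab_retention` function and its arguments are hypothetical. On a version that supports `desktopSessionCleanupPeriodDays`, a transcript is deleted once it's older than both that limit and `cleanupPeriodDays`, and `0` sets no age limit.

```bash theme={null}
# Hypothetical model, not Claude Code's implementation.
# Arguments: whether the organization's configuration requires deletion (yes/no),
# cleanupPeriodDays, desktopSessionCleanupPeriodDays ("" if unset).
code_tab_retention() {
  local org_required="$1" cleanup_days="$2" desktop_days="$3"

  if [ "$org_required" = "yes" ]; then
    echo "$cleanup_days days"    # for example, managed settings or HIPAA
  elif [ "${desktop_days:-0}" -gt 0 ]; then
    # deleted once older than both limits, so the longer one applies
    echo "$(( desktop_days > cleanup_days ? desktop_days : cleanup_days )) days"
  else
    echo "kept"                  # default: no age limit
  fi
}

code_tab_retention yes 30 90   # prints 30 days
code_tab_retention no 30 ""    # prints kept
```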

#### Cowork transcript retention

Claude Code doesn't delete the transcripts of a closed local Cowork session, however old they are. Claude Desktop can delete them, for example under the [HIPAA configuration](https://claude.com/docs/cowork/hipaa-setup#when-claude-desktop-deletes-cowork-tasks). While a session is open, Claude Code can delete transcripts that the session no longer uses, such as when `cleanupPeriodDays` from [managed settings](/docs/en/managed-settings#where-and-when-a-policy-applies) is in effect in the session.

### Session scratchpad directory

The scratchpad is a per-session directory that Claude Code gives Claude for temporary files: intermediate results, helper scripts, and drafts that don't belong in your project. When Claude says it saved something "to the scratchpad", the file is there. Claude uses it instead of `/tmp`, and can create, edit, and read files in it without a permission prompt.

To get the scratchpad's exact path, ask Claude. Claude Code creates the scratchpad inside its temp directory. These are the temp directory's paths on each platform:

* **macOS**: `/private/tmp/claude-<uid>/`
* **Linux**: `/tmp/claude-<uid>/`, or `$TMPDIR/claude-<uid>/` when `$TMPDIR` is set
* **Windows**: `%TEMP%\claude\`
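
On macOS and Linux, you can work out the default temp directory from the shell. This sketch assumes `<uid>` is the numeric user ID that `id -u` prints. The `claude_temp_dir` helper is hypothetical, covers only the default locations, and doesn't handle Windows.

```bash theme={null}
# Hypothetical helper: print the default Claude Code temp directory.
# The optional argument overrides the platform name from `uname -s`.
claude_temp_dir() {
  local os="${1:-$(uname -s)}" uid base
  uid="$(id -u)"   # assumption: <uid> is the numeric user ID

  case "$os" in
    Darwin)
      echo "/private/tmp/claude-$uid/"
      ;;
    Linux)
      base="${TMPDIR:-/tmp}"
      echo "${base%/}/claude-$uid/"   # drop a trailing slash from $TMPDIR
      ;;
    *)
      echo "unsupported platform: $os" >&2
      return 1
      ;;
  esac
}

claude_temp_dir
```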

To move the temp directory, set the [`CLAUDE_CODE_TMPDIR`](/docs/en/env-vars) environment variable. Hooks receive the current session's scratchpad path in the [`scratchpad_dir`](/docs/en/hooks#common-input-fields) field.
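
A command hook could read that field from the JSON it receives on stdin. This is a minimal sketch: the function name and the sample path are hypothetical, and it assumes the path contains no escaped quotes or backslashes.

```bash theme={null}
# Hypothetical helper: print the scratchpad_dir value from hook JSON on stdin.
# Assumption: the value has no escaped quotes or backslashes.
# Prints nothing when the field is absent.
scratchpad_from_hook_input() {
  sed -n 's/.*"scratchpad_dir"[[:space:]]*:[[:space:]]*"\([^"]*\)".*/\1/p'
}

# Placeholder input standing in for what a hook receives.
printf '%s\n' '{"scratchpad_dir": "/tmp/example/scratch"}' | scratchpad_from_hook_input
# prints /tmp/example/scratch
```

A JSON parser is the safer choice for Windows paths, where backslashes are escaped.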

Scratchpad files last as long as the session's transcript: the [retention sweep](#cleaned-up-automatically) deletes the scratchpad when it deletes the transcript, and [`claude purge`](#clear-local-data) doesn't touch the temp directory. Because the scratchpad sits under the system temp location, your operating system can also clear it, such as on restart. To keep something Claude wrote there, ask Claude to move it into your project.
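
If you already know the scratchpad's path, you could also copy a file out yourself. In this sketch, the `keep_from_scratchpad` helper, the `SCRATCHPAD` variable, and the file names are hypothetical.

```bash theme={null}
# Hypothetical helper: copy one scratchpad file into a project directory
# without overwriting an existing file.
keep_from_scratchpad() {
  local src="$1/$2" dest="$3/$2"

  if [ ! -f "$src" ]; then
    echo "not found: $src" >&2
    return 1
  fi
  if [ -e "$dest" ]; then
    echo "already exists: $dest" >&2
    return 1
  fi

  mkdir -p -- "$(dirname -- "$dest")" && cp -p -- "$src" "$dest"
}

# Example, with SCRATCHPAD set to the path Claude gave you:
# keep_from_scratchpad "$SCRATCHPAD" notes.md ~/work/my-repo/docs
```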

A session has a scratchpad only when all of these hold:

* You're signed in with a claude.ai account rather than an API key
* The session uses the Anthropic API, not Amazon Bedrock, Google Cloud's Agent Platform, or Microsoft Foundry
* [`enableArtifact`](/docs/en/settings-reference#enableartifact) isn't set to `false`

### Kept until you delete them

Unless a row says otherwise, the retention sweep doesn't remove the paths below, and Claude Code keeps them until you delete them.

| Path under `~/.claude/` | Contents |
| - | - |
| `history.jsonl` | Prompts you've typed, with timestamp and project path. Used for up-arrow recall, `Ctrl+R` history search, and `!` shell-command completion. Each sweep removes the entries older than `cleanupPeriodDays` when the [HIPAA configuration applies to your sessions](/docs/en/hipaa-setup#check-how-developers-sign-in-and-connect). |
| `stats-cache.json` | Aggregated token and cost counts shown by `/usage` |
| `remote-settings.json` | Cached copy of [server-managed settings](/docs/en/server-managed-settings) for your organization, or `{}` when your organization has configured none. Only present when the session [fetches them](/docs/en/server-managed-settings#platform-availability). Claude Code checks for updates at startup and hourly during a session. Claude Code deletes it when you log out. |
| `remote-settings-consent.json` | Per-organization or per-gateway hash of server-managed settings that need approval, such as hooks. Covers settings you [approved](/docs/en/server-managed-settings#approval-memory) and settings Claude Code [applied without asking](/docs/en/server-managed-settings#security-approval-dialogs). |
| `cache/changelog.md` | Cached copy of the Claude Code changelog, shown by `/release-notes`. Refreshed in the background. |
| `policy-limits.json` | Cached feature policy settings for your organization. Only present for some account types. Refreshed automatically. A `policy-limits.json.stamp.json` sidecar records which account or API key the cache belongs to. Claude Code deletes both files when you log out. |
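
Several of these files exist only for some accounts, so it can help to check which ones are on your machine. This read-only sketch uses a hypothetical `report_kept_files` helper and assumes the default `~/.claude` location.

```bash theme={null}
# Hypothetical helper: report the size of each file from the table.
# Assumption: the directory is ~/.claude unless you pass another path.
report_kept_files() {
  local root="${1:-$HOME/.claude}" name

  for name in history.jsonl stats-cache.json remote-settings.json \
    remote-settings-consent.json cache/changelog.md policy-limits.json; do
    if [ -f "$root/$name" ]; then
      # Arithmetic expansion strips the padding some wc versions add.
      printf '%s: %d bytes\n' "$name" "$(( $(wc -c < "$root/$name") ))"
    else
      printf '%s: not present\n' "$name"
    fi
  done
}

report_kept_files
```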

#### State files to keep

Depending on which features you use, `~/.claude/` also holds files that the tables under [Application data](#application-data) don't list. Of those, caches and lock files are safe to delete. Keep these state files:

* `.credentials.json`: your [login credentials](/docs/en/authentication#credential-management)
* `agent-memory/`: [subagent memory](/docs/en/sub-agents#enable-persistent-memory)
* `jobs/` and `daemon/`: [background session](/docs/en/agent-view#where-state-is-stored) state

### Plaintext storage

Transcripts and history are not encrypted at rest. OS file permissions are the only protection. If a tool reads a `.env` file or a command prints a credential, that value is written to `projects/<project>/<session>.jsonl`. You can reduce exposure in the following ways:

* Lower `cleanupPeriodDays` to shorten how long Claude Code keeps transcripts
* Set an age limit for transcripts from Claude Desktop's Code tab too; see the [`desktopSessionCleanupPeriodDays`](/docs/en/settings-reference#desktopsessioncleanupperioddays) setting and its version requirement
* Skip writing transcripts with one of these options. With any of them, some session files are still saved to disk, such as [debug logs](#cleaned-up-automatically) while debug logging is on.
  * **Interactive, `-p`, or Agent SDK session**: set the [`CLAUDE_CODE_SKIP_PROMPT_HISTORY`](/docs/en/env-vars) environment variable, which also skips prompt history
  * **`-p` session**: pass the `--no-session-persistence` flag
  * **TypeScript Agent SDK**: set the `persistSession` option to `false`
* Use [permission rules](/docs/en/permissions) to deny reads of credential files
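
The sketch below shows one way to check existing transcripts for a string and to start sessions that skip writing them. The three function names and the `DATABASE_PASSWORD` variable are hypothetical, and `1` as the value that enables `CLAUDE_CODE_SKIP_PROMPT_HISTORY` is an assumption.

```bash theme={null}
# Hypothetical helper: list transcripts that contain a fixed string.
find_exposed_transcripts() {
  local needle="$1" root="${2:-$HOME/.claude}"
  find "$root/projects" -type f -name '*.jsonl' -exec grep -lF -e "$needle" {} +
}

# Hypothetical wrapper: skip transcripts and prompt history for one session.
# Assumption: the value 1 enables the variable.
claude_private() {
  CLAUDE_CODE_SKIP_PROMPT_HISTORY=1 claude "$@"
}

# Hypothetical wrapper: run one -p prompt without session persistence.
claude_once() {
  claude -p --no-session-persistence "$1"
}

# Example with a placeholder variable name:
# find_exposed_transcripts 'DATABASE_PASSWORD='
```

Searching for a variable name rather than the secret itself keeps the secret out of your shell history.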

### Clear local data

Run `claude purge` to delete the state Claude Code holds for one project. It deletes:

* Transcripts and auto memory under `projects/`
* Per-session `tasks/`, `debug/`, and `file-history/` entries
* Matching prompt lines in `history.jsonl`
* The project's entry in `~/.claude.json`

Images you pasted or attached in the project's sessions and each session's [scratchpad](#session-scratchpad-directory) are in Claude Code's [temp directory](#session-scratchpad-directory), so the purge doesn't remove them. The [retention sweep](#cleaned-up-automatically) deletes the images once they're older than `cleanupPeriodDays`.

The command prints the full deletion plan and asks for confirmation before removing anything.

Before v2.1.288, the command was `claude project purge`.
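
A script that runs on machines with different versions could pick the command name by version. This sketch uses a hypothetical `purge_command_for` helper and assumes a plain `major.minor.patch` version string and a `sort` that supports `-V`.

```bash theme={null}
# Hypothetical helper: print the purge command for a given Claude Code version.
# Assumptions: the version looks like 2.1.300, and sort supports -V.
purge_command_for() {
  local version="$1" cutoff="2.1.288" lowest
  lowest="$(printf '%s\n%s\n' "$cutoff" "$version" | sort -V | head -n 1)"

  if [ "$lowest" = "$cutoff" ]; then
    echo "claude purge"           # version is at or above the cutoff
  else
    echo "claude project purge"   # version is below the cutoff
  fi
}

purge_command_for 2.1.200   # prints claude project purge
purge_command_for 2.1.288   # prints claude purge
```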

The examples below use `~/work/my-repo` as a placeholder. Replace it with the path to your project. If no state matches the path, the command prints an error and exits with status 1.

Preview the plan without deleting anything:

```bash theme={null}
claude purge ~/work/my-repo --dry-run
```

The plan lists each matching item and why it is included:

```text theme={null}
Purge plan for /home/user/work/my-repo:

  dir:    /home/user/.claude/projects/-home-user-work-my-repo
           project transcripts (.jsonl) and memory/
  config: projects["/home/user/work/my-repo"]
           project entry in ~/.claude.json (trust, history, MCP servers)
  filter: /home/user/.claude/history.jsonl
           12 prompt(s) typed in this project

shell-snapshots/ are not project-scoped and will not be touched
backups/ may still contain this project entry in old .claude.json snapshots (/home/user/.claude/backups)
Dry run: 3 item(s) would be deleted.
```

Delete with a single confirmation prompt:

```bash theme={null}
claude purge ~/work/my-repo
```

The command prints the same plan, then asks `Delete 3 item(s) for /home/user/work/my-repo from this computer? This can't be undone. [y/N]` and deletes only if you answer `y`.

Omit the path to pick a project from an interactive list.

Skip the confirmation prompt for use in scripts:

```bash theme={null}
claude purge ~/work/my-repo --yes
```

Other options:

* Pass `--all` instead of a path to purge state for every project at once. This deletes `history.jsonl` outright rather than filtering it.
* Pass `-i` to step through the deletion plan one item at a time.
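
To purge a few specific projects rather than all of them, a script could combine `--dry-run` and `--yes`. The `purge_projects` helper and the second path are hypothetical. The sketch skips a path when no state matches it, because the command then exits with status 1.

```bash theme={null}
# Hypothetical helper: print each plan, then purge without prompting.
purge_projects() {
  local project

  for project in "$@"; do
    # The command exits with status 1 when no state matches the path.
    if ! claude purge "$project" --dry-run; then
      echo "skipping $project" >&2
      continue
    fi
    claude purge "$project" --yes
  done
}

# Example with placeholder paths:
# purge_projects ~/work/my-repo ~/work/old-repo
```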

The command leaves `shell-snapshots/` and `backups/` alone because they aren't project-scoped, and it warns about them in the plan output. If anyone ran [`/heapdump`](/docs/en/troubleshooting#high-cpu-or-memory-usage) on the machine, also delete the `.heapsnapshot` files it wrote. A heap snapshot can contain the full conversation and any credentials the process held, and neither the retention sweep nor the purge touches it.
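
One way to find leftover snapshots is to search by extension. Both helpers below are hypothetical, and they assume the snapshots are somewhere under your home directory.

```bash theme={null}
# Hypothetical helper: list heap snapshots under a directory.
# Assumption: the files are under $HOME unless you pass another path.
list_heap_snapshots() {
  find "${1:-$HOME}" -type f -name '*.heapsnapshot' 2>/dev/null
}

# Hypothetical helper: -ok asks for confirmation before running rm on each file.
delete_heap_snapshots() {
  find "${1:-$HOME}" -type f -name '*.heapsnapshot' -ok rm -- {} \;
}

# Review the list first, then delete:
# list_heap_snapshots
# delete_heap_snapshots
```

Other tools, such as Node.js, use the same extension, so the per-file prompt lets you keep snapshots that didn't come from `/heapdump`.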

You can also delete any of the application-data paths above yourself, apart from the [state files to keep](#state-files-to-keep). This table shows what you lose when you delete each one:

| Delete | You lose |
| - | - |
| `~/.claude/projects/` | Resume, continue, and rewind for past sessions, and auto memory for every project |
| `~/.claude/history.jsonl` | Up-arrow prompt recall, `Ctrl+R` history search, and `!` shell-command completion |
| `~/.claude/paste-cache/` | Pasted text in recalled prompts; see [paste large content](/docs/en/terminal-config#paste-large-content) |
| `~/.claude/uploads/` | Attachments that past [Remote Control](/docs/en/remote-control) sessions refer to by path |
| `~/.claude/file-history/` | Checkpoint restore for past sessions, and any `.env` copies from removed worktrees |
| `~/.claude/stats-cache.json` | Historical totals shown by `/usage` |
| `~/.claude/usage-data/` | Past [`/insights`](/docs/en/costs#analyze-your-usage-patterns) reports and the cached analysis data used to build them |
| `~/.claude/feedback-bundles/` | Feedback and bug-report archives you haven't yet sent to your Anthropic account team |
| `~/.claude/feedback/drafts/` | [Claude-drafted feedback](/docs/en/tools-reference#sendfeedback-tool-behavior) you haven't sent |
| `~/.claude/remote-settings.json` | The [cached copy of your organization's server-managed settings](/docs/en/server-managed-settings#fetch-and-caching-behavior). Re-fetched the next time Claude Code starts. |
| `~/.claude/cache/changelog.md` | Nothing. Refreshed in the background. |
| `~/.claude/policy-limits.json` | Nothing. Refreshed automatically. |
| `~/.claude/tasks/` | Your [task lists](/docs/en/interactive-mode#task-list), including any still in use |
| `~/.claude/skills/.trash/`, `~/.claude/plugins/.trash/` | The chance to recover [synced skills](/docs/en/skills#how-synced-skills-behave) and [synced plugins](/docs/en/plugins/loading#synced-plugins) that Claude Code removed |
| `~/.claude/plugins/installed_plugins.set-aside.<date>.<hash>.json`, `~/.claude/plugins/installed_plugins.unreadable.<date>.<hash>.kept` | Copies of plugin install records that Claude Code dropped or couldn't read. Nothing reads them back. |
| `~/.claude/session-env/` | The environment variables that hooks saved for each session through [`CLAUDE_ENV_FILE`](/docs/en/hooks#persist-environment-variables) |
| `~/.claude/debug/`, `~/.claude/plans/`, `~/.claude/shell-snapshots/` | Nothing user-facing |
| `~/.claude/backups/` | The earlier copies you can [restore `~/.claude.json` from](/docs/en/errors#configuration-error-in-claude-json) |
| `~/.claude/todos/`, `~/.claude/statsig/`, `~/.claude/logs/`, `~/.claude/image-cache/` | Nothing. Legacy directories not written by current versions. |

Don't delete `~/.claude.json`, `~/.claude/settings.json`, or `~/.claude/plugins/`: those hold your account details, preferences, and installed plugins.
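
If you script manual cleanup, an allowlist is less risky than a list of exclusions. This sketch accepts only the paths whose table entry starts with "Nothing" and names no recoverable data. The `remove_claude_data` helper is hypothetical, and it assumes the default `~/.claude` location and that no session is running.

```bash theme={null}
# Hypothetical helper: delete one allowlisted path under ~/.claude.
# Assumptions: default location unless you pass another, and no running session.
remove_claude_data() {
  local name="${1%/}" root="${2:-$HOME/.claude}"

  case "$name" in
    cache/changelog.md | policy-limits.json | debug | plans | shell-snapshots | \
      todos | statsig | logs | image-cache)
      rm -rf -- "${root:?}/$name"   # :? aborts if root is empty
      ;;
    *)
      echo "refusing to delete: $name" >&2
      return 1
      ;;
  esac
}

# Example:
# remove_claude_data debug
```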

#### Finish a failed `claude purge`

If `claude purge` prints `Couldn't delete`, fix the cause or follow the instructions shown for each listed item. Then run the same command again, adding the project's path if you picked the project from the interactive list.

If the failed purge ran on a version before v2.1.339, also manually delete any paths in its `Couldn't delete` list that are inside `~/.claude/projects/`, `~/.claude/tasks/`, `~/.claude/debug/`, or `~/.claude/file-history/`.
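
To pick out those paths, you could copy the list into a file and filter it. This sketch assumes you saved one absolute path per line in a hypothetical `failed-paths.txt`. The `paths_to_delete_by_hand` helper is also hypothetical, and it only prints paths, so you can review them before deleting.

```bash theme={null}
# Hypothetical helper: read absolute paths on stdin and print the ones
# inside the four directories that need manual cleanup.
paths_to_delete_by_hand() {
  local root="${1:-$HOME/.claude}" path

  # The -n test keeps a final line that has no trailing newline.
  while IFS= read -r path || [ -n "$path" ]; do
    case "$path" in
      "$root"/projects/* | "$root"/tasks/* | "$root"/debug/* | "$root"/file-history/*)
        printf '%s\n' "$path"
        ;;
    esac
  done
}

# Example, assuming one path per line in failed-paths.txt:
# paths_to_delete_by_hand < failed-paths.txt
```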

## Related resources

* [Manage Claude's memory](/docs/en/memory): write and organize CLAUDE.md, rules, and auto memory
* [Configure settings](/docs/en/settings): set permissions, hooks, environment variables, and model defaults
* [Create skills](/docs/en/skills): build reusable prompts and workflows
* [Configure subagents](/docs/en/sub-agents): define specialized agents with their own context