# Let Claude coordinate ongoing work with Projects
Source: https://code.claude.com/docs/en/claude-projects

Hand Claude a stream of related tasks in one conversation and let it run them as parallel cloud sessions that share repositories, instructions, and memory.

> [!NOTE]
>
> Projects are in public beta on Pro, Max, Ultra, Team, and Enterprise plans. Look for the **Projects** item in the sidebar at [claude.ai/code](https://claude.ai/code) or in the Code tab of the [desktop app](/docs/en/desktop). If you don't see it there, check the **More** menu or the tabs in **Your library**.
>
> * **Pro, Max, and Ultra**: if you don't see the **Projects** item, Anthropic might not have turned Projects on for your account.
> * **Team and Enterprise**: if you don't see the **Projects** item, ask an [Owner](/docs/en/server-managed-settings#access-control) to [turn Projects on](#turn-projects-on-for-your-organization). If you see "Project coordinator is off for your organization" or "Projects aren't available to you right now", do the same. If you're on a custom role, ask the Owner to check [the permissions your role needs](#give-custom-roles-access-to-projects).
> * **Enterprise Standard and Chat seats**: select **Projects** in the sidebar at [claude.ai](https://claude.ai). Your seat doesn't include Claude Code, so the Code tab isn't available to you.
>
> To run work in parallel without Projects, see [Run agents in parallel](/docs/en/agents).

A project is one ongoing conversation where Claude coordinates a stream of related work for you. You tell it what needs doing and it starts a thread for each task.

Threads run in parallel, and you can check on them and steer them from your phone. Each one is a [cloud session](/docs/en/claude-code-on-the-web) unless you let Claude [run it on your computer](#run-a-thread-on-your-own-computer). Cloud threads keep going after you close your laptop.

## What you can do with a project

If you already know the work you want a project to run, go straight to [Create a project](#create-a-project).

With a project, you send work to Claude as it comes up and check back on the results:

* **Send work to one place**: paste a bug report, a stack trace, or a list of tasks into the project conversation whenever one comes up. Claude starts a thread for each piece of work or passes it to the thread already working in that area, and answers quick questions in place.
* **Set context once**: every new thread starts with the project's instructions, so a rule you state once, such as which branch to target, reaches all of them.
* **Walk away and come back to finished work**: the [Overview pane](#see-what-needs-you-in-overview) shows which threads finished, which pull requests are ready for review, and which thread is waiting for your answer.

[Classic projects](#classic-projects) are the earlier kind of project in claude.ai chat and Cowork. They group conversations and reference files but have no threads.

## When to use a project

A project is worth creating when the work has a goal that outlasts one session and keeps producing tasks. These kinds of work suit a project well:

* **One goal across many repositories**: "Bring every service up to the new lint config." Claude can run a thread per repository, each with its own pull request, and the [Overview pane](#see-what-needs-you-in-overview) shows which ones are ready for review.
* **An area you keep feeding**: the bugs, stack traces, and review requests for one service, pasted into the conversation as they reach you. When you tell Claude to remember a pitfall after one fix, it goes into [project memory](#give-a-project-standing-context) for the next fix.
* **A build or migration bigger than a session**: "Build what `docs/spec.md` describes" or "Move the app off the deprecated ORM." The work splits into threads that each take a part. Decisions you ask Claude to remember early on reach the later cloud threads, and the spec changes and bugs you find during the build go into the same conversation.
* **Work that isn't code**: a folder of contracts or a support-ticket export you keep coming back to with new questions, such as "find the ten most common integration mistakes in these tickets." Upload the documents instead of adding a repository, and threads deliver each write-up as a file in the project's [**Context** tab](#see-what-needs-you-in-overview).

In any of these cases, you can send a batch of tasks, tell Claude to start without asking you to confirm, and walk away. When you're back, the threads that need you are under [**Waiting on you**](#see-what-needs-you-in-overview). You can also ask Claude to put part of the work on a schedule as a [cloud scheduled task](/docs/en/routines). If one of these cases matches your work, [create a project](#create-a-project).

### When something else fits better

Use something other than a project in these cases:

* **One task that fits in a session**: "Fix the flaky login test." Start a [cloud session](/docs/en/claude-code-on-the-web) yourself.
* **Work where every task needs your machine**: for example, work that depends on a local database, a device emulator, or an API behind your VPN. Use a local session, or [agent view](/docs/en/agent-view) to run several at once. If the work only needs local files, upload them to the project instead.
* **One task that repeats on a schedule with no conversation around it**: "Post a dependency report every Monday." Create a [cloud scheduled task](/docs/en/routines) on its own.
* **Several people giving Claude work and steering it together in a Slack channel**: see [Claude Tag](https://claude.com/docs/claude-tag/overview).

For the occasional task that needs a local database or tool, stay in the project and ask Claude to [run that task's thread on your computer](#run-a-thread-on-your-own-computer).
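
These cases can be read as a short decision. The sketch below paraphrases them in code. The `Work` fields and the `suggest` function are hypothetical, and the order of the checks is an assumption, since this page doesn't rank the cases when several apply.

```python
from dataclasses import dataclass


@dataclass
class Work:
    """Hypothetical description of the work you want to hand off."""
    steered_by_team_in_slack: bool = False
    every_task_needs_machine: bool = False  # database, emulator, VPN-only API
    scheduled_without_conversation: bool = False
    single_task: bool = False  # one task that fits in a session


def suggest(work: Work) -> str:
    # Assumption: earlier checks take priority when several cases apply.
    if work.steered_by_team_in_slack:
        return "Claude Tag"
    if work.every_task_needs_machine:
        return "local session or agent view"
    if work.scheduled_without_conversation:
        return "cloud scheduled task"
    if work.single_task:
        return "cloud session"
    # Ongoing work that keeps producing tasks is what a project is for.
    return "project"


print(suggest(Work(single_task=True)))  # cloud session
print(suggest(Work()))  # project
```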

A project uses up your plan faster than a single session does. [Usage and cost](#usage-and-cost) covers what draws on your plan and how to keep usage down.

## How a project is organized

A project is one coordinating conversation with Claude plus the threads it starts to do the work. These are its parts:

* **The project conversation**: one long-running session where Claude acts as the Project coordinator. In that role, Claude takes what you send, decides what becomes a thread, and keeps track of every thread it started. It sees what threads report back, not every step they take.
* **Threads**: the workers. Each is a separate session with its own context window that does one piece of work and reports back to the conversation when it finishes. A cloud thread works on its own branch and opens a pull request when the work calls for one.
* **What a cloud thread starts with**:
  * The project's repositories and files, plus its [instructions and memory](#give-a-project-standing-context)
  * The `CLAUDE.md` in [each of the project's repositories](#what-threads-pick-up-from-your-repositories), but not the servers in their `.mcp.json` or the hooks, permission rules, and `env` in their `.claude/settings.json`
  * The [connectors](#get-skills-plugins-connectors-and-tools-into-threads) on your claude.ai account that the [network access](/docs/en/cloud-environments#network-access) of the thread's environment allows
  * A [cloud environment](#choose-an-environment-for-threads) that sets its network access, environment variables, network secrets, and installed tools
* **The Overview pane**: where you [see all the threads at once](#see-what-needs-you-in-overview) and which of them need you.

Cloud threads don't pick up anything from the Claude Code setup on your own machine. [Get skills, plugins, connectors, and tools into threads](#get-skills-plugins-connectors-and-tools-into-threads) covers how to give them what they'd otherwise be missing.

Here is how those parts connect, from you through the conversation to the threads doing the work, with Overview tracking their state:

![Diagram of a project. You write in the project conversation, where Claude answers or starts a thread. Each cloud thread works on its own branch and pull request. The Overview pane lists threads by state, such as ready for review, waiting on you, and working.](https://mintcdn.com/claude-code/e8CLbxM17eD7cAiv/images/claude-projects-overview.svg?fit=max\&auto=format\&n=e8CLbxM17eD7cAiv\&q=85\&s=dbf446f69f0bbdb9961d21af207cb93b)
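
Before you add a repository, it can help to list the configuration a cloud thread won't pick up from it. This is a minimal sketch, assuming MCP servers sit under an `mcpServers` key in `.mcp.json` and permission rules under a `permissions` key in `.claude/settings.json`. The `audit` function and the sample files are hypothetical.

```python
import json
import tempfile
from pathlib import Path

# Assumption: these top-level keys hold hooks, permission rules, and env.
SKIPPED_KEYS = ("hooks", "permissions", "env")


def audit(repo: Path) -> dict:
    """Hypothetical helper: split repository config into loaded and skipped."""
    loaded, skipped = [], []
    if (repo / "CLAUDE.md").is_file():
        loaded.append("CLAUDE.md")

    mcp = repo / ".mcp.json"
    if mcp.is_file():
        # Assumption: servers are listed under "mcpServers".
        servers = json.loads(mcp.read_text(encoding="utf-8")).get("mcpServers", {})
        skipped += [f".mcp.json server: {name}" for name in sorted(servers)]

    settings = repo / ".claude" / "settings.json"
    if settings.is_file():
        data = json.loads(settings.read_text(encoding="utf-8"))
        skipped += [f".claude/settings.json: {key}" for key in SKIPPED_KEYS if key in data]

    return {"loaded": loaded, "skipped": skipped}


# Build a throwaway sample repository and audit it.
with tempfile.TemporaryDirectory() as tmp:
    root = Path(tmp)
    (root / ".claude").mkdir()
    (root / "CLAUDE.md").write_text("Target the main branch.\n", encoding="utf-8")
    (root / ".mcp.json").write_text(json.dumps({"mcpServers": {"db": {}}}), encoding="utf-8")
    (root / ".claude" / "settings.json").write_text(
        json.dumps({"env": {"DEBUG": "1"}}), encoding="utf-8"
    )
    report = audit(root)

print(report["loaded"])  # ['CLAUDE.md']
print(report["skipped"])  # ['.mcp.json server: db', '.claude/settings.json: env']
```

Anything in the skipped list is something to supply another way, such as a claude.ai connector or an environment variable in the cloud environment.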

## Create a project

You create and use projects at [claude.ai/code](https://claude.ai/code), in the Code tab of the desktop app, or in the Claude mobile app for [iOS](https://apps.apple.com/us/app/claude-by-anthropic/id6473753684) and [Android](https://play.google.com/store/apps/details?id=com.anthropic.claude). In the browser and the desktop app, you can start a project in these ways:

* **From scratch**, when you know the stream of work you want Claude to run: open the **New project** dialog and name it. [Start a new project from scratch](#start-a-new-project-from-scratch) walks through the dialog.
* **From a cloud session that's already doing the work**: [bring the session's work into a project](#start-from-an-existing-cloud-session).

[Check the prerequisites](#check-the-prerequisites) first.

### Prerequisites

Before you create a project, check your plan, your GitHub setup, and what the work needs to reach:

* **Plan**: you're on a Pro, Max, Ultra, or Team plan, or you have an Enterprise seat other than **Lite**. Then check that you see a **New project** or **New** button:
  * **Pro, Max, and Ultra**: open [claude.ai/code/projects/browse](https://claude.ai/code/projects/browse) in a browser and look for the button. If you see "Page not found", Anthropic might not have turned Projects on for your account.
  * **Team and Enterprise**: [Projects must be on for your organization](#turn-projects-on-for-your-organization). On the **Projects** page in claude.ai chat or Cowork, a **New project** button isn't a sign that Projects are on, because it also creates [classic projects](#classic-projects). To check, open [claude.ai/code/projects/browse](https://claude.ai/code/projects/browse) in a browser. That page opens on Enterprise **Standard** and **Chat** seats too. If you don't see the **New project** button there, ask an Owner.
* **GitHub, if the project will work on code**: your code is on github.com rather than GitHub Enterprise Server, GitLab, or Bitbucket. Your connected GitHub account has push access to the repository, and the Claude GitHub App is installed on it. [Set up GitHub access](#set-up-github-access) has the steps.
* **Network access, secrets, and tools**: for cloud threads, these come from the project's [cloud environment](#choose-an-environment-for-threads). The default environment already reaches [common package registries](/docs/en/cloud-environments#default-allowed-domains), so check this only if the work needs other domains, a secret, or a tool that isn't preinstalled. If the work needs an MCP server, check that it shows as connected in your [claude.ai connectors](https://claude.ai/customize/connectors).
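
To check the github.com requirement, look at the host in the repository's remote URL, which `git remote get-url origin` prints. The sketch below handles both URL and `user@host:path` remotes. The function names and sample repositories are hypothetical, and it assumes the remote doesn't use an SSH host alias.

```python
from urllib.parse import urlparse

# ssh.github.com is GitHub's host for SSH over port 443.
GITHUB_HOSTS = {"github.com", "ssh.github.com"}


def remote_host(url: str) -> str:
    """Return the host part of a git remote URL."""
    if "://" in url:
        return (urlparse(url).hostname or "").lower()
    # scp-style remote: [user@]host:path
    return url.split(":", 1)[0].rsplit("@", 1)[-1].lower()


def is_on_github_com(url: str) -> bool:
    # Assumption: no SSH config alias hides the real host name.
    return remote_host(url) in GITHUB_HOSTS


# Hypothetical repositories.
print(is_on_github_com("git@github.com:example-org/api.git"))  # True
print(is_on_github_com("https://gitlab.com/example-org/api.git"))  # False
```

This covers only where the code is hosted. Push access and the Claude GitHub App install are separate checks.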

### Start a new project from scratch

To start a project from scratch, open the **New project** dialog, name the stream of work, and optionally give it a goal and the repositories and files it works on.

**1. Open Projects**

In a browser, go to [claude.ai/code/projects/browse](https://claude.ai/code/projects/browse). In the Code tab of the desktop app, select **Projects** in the left sidebar, in its **More** menu, or in the tabs of **Your library**.

On that page, select **New project** or **New**.

**2. Fill in the New project dialog**

Scope the project to one stream of work you'll keep adding to, such as everything it takes to keep one API under its latency target. [When to use a project](#when-to-use-a-project) has more examples. Then fill in the dialog's fields:

* **Name**: how the project appears in the **Projects** list.
* **What do you want to work on?** (optional): one line that becomes the project's goal, such as "Hold p95 API latency under 200 ms". Claude in the conversation works toward it. You can add a goal later in **Project settings > Memory**.
* **Context** (optional): the GitHub repositories this project works on, plus any files, folders, or Google Drive folders threads should read. Click **+** for each. Add the repositories most tasks need rather than every one the work might touch; [Decide which repositories to add](#decide-which-repositories-to-add) covers the choice, and you can add more later in **Project settings > Environment**.
* **Project coordinator**: if you see this toggle, leave it on. If you turn it off, you create a [classic project](#classic-projects).

Standing rules for how threads should work go in [project instructions](#give-a-project-standing-context), which you set after the project exists.

**3. Create the project**

Click **Create project**. The project's conversation opens with a message box at the bottom, where you describe work for Claude.

On your first project, Claude takes a turn of its own as soon as the project is created, unless you send a message first. That turn uses your plan. In it, Claude may:

* Start one thread that explores the repository and proposes next steps, if the project has a repository it can read.
* Post **Setup recommendations**: repositories to add and scheduled tasks to create. Each recommended repository and scheduled task is on by default. Turn off the ones you don't want, then click **Update setup** to add the rest, or ignore the recommendations and describe work yourself.

The project is now in the sidebar, and its conversation is open. [Your first batch](#your-first-batch) covers what to set up before you send it work.

### Start from an existing session

On Team and Enterprise plans, you don't see a **Continue in project** option in a session's sidebar menu. On a Team plan, use [**Move to project**](#move-into-a-project) for a cloud session instead. On an Enterprise plan, [bring the session's work into a project yourself](#bring-work-into-a-project-yourself).

To bring a session's work into a project, look for the **Continue in project** or **Move to project** option in the session's sidebar menu or its **Move** submenu. If you see the **Move to project** option for a cloud session, [move the session into a project](#move-into-a-project).

If you see the **Continue in project** option for a session you started yourself, choose it, then pick from its submenu:

* Choose **Continue as new project** to create a new project from the session. The project opens, and Claude reads the session and posts **Setup recommendations** in the project conversation for you to confirm. The original session stays in your session list. If it was in the middle of a turn it keeps running, so stop it yourself if you don't want both working at once.
* Choose one of your existing projects to bring the session's work into that project. That project opens, and a message sent on your behalf asks Claude to read the session and pick up where it left off. The original session stays in your session list, unchanged.

To get the **Continue in project** option for a session on your own machine, connect it through [Remote Control](/docs/en/remote-control#start-a-remote-control-session). From a project, Claude can't read the transcript of a session that connected while the [**Require trusted devices**](/docs/en/remote-control#trusted-devices) setting was on for your account. If that setting is off:

1. If the session isn't connected yet, run `/remote-control` in it. If it connected while that setting was on, disconnect it and connect it again first.
2. In a browser, find the session's row in the sidebar at [claude.ai/code](https://claude.ai/code), open its menu, and pick from the **Move > Continue in project** submenu.

#### Bring a session's work into a project yourself

If you don't see the **Continue in project** or **Move to project** option for a session, [start a project from scratch](#start-a-new-project-from-scratch) or open an existing one. Then either describe the session's work in the project conversation, or push the session's branch, add its repository to the project, and tell Claude the branch name.

Do the same for a session on your own machine if you don't see the **Move to project** option and one of these applies:

* The [**Require trusted devices**](/docs/en/remote-control#trusted-devices) setting is on for your account.
* You don't use Remote Control.
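
The push-and-describe route can be scripted. This is a minimal sketch, assuming Git 2.22 or later (for `git branch --show-current`), a remote named `origin`, and work that's already committed. The function names and the wording of the message are hypothetical.

```python
import subprocess


def git(folder: str, *args: str) -> str:
    """Run a git command in the folder and return its trimmed output."""
    result = subprocess.run(
        ["git", "-C", folder, *args], check=True, capture_output=True, text=True
    )
    return result.stdout.strip()


def handoff_message(repo_name: str, branch: str, summary: str) -> str:
    # Hypothetical wording: any message that names the branch works.
    return f"Continue the work on branch {branch} in {repo_name}. {summary}"


def push_and_describe(folder: str, repo_name: str, summary: str) -> str:
    """Push the current branch and return a message to paste into the project."""
    branch = git(folder, "branch", "--show-current")
    if not branch:
        raise RuntimeError("HEAD is detached; check out a branch first")
    # Assumption: the remote is named origin.
    git(folder, "push", "--set-upstream", "origin", branch)
    return handoff_message(repo_name, branch, summary)


# Hypothetical repository and branch names.
print(handoff_message("example-org/api", "fix-login", "The retry test still fails."))
```

Call `push_and_describe` with the session's folder, add the repository to the project, and paste the returned message into the conversation.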

### Move a chat or cloud session into a project

You can move a claude.ai chat or a cloud session into a project, where it continues as a thread. Open the chat's or session's menu, choose **Move to project**, pick a project, and confirm if you're asked to. **Move to project** is available on Pro, Max, Ultra, and Team plans if you have Projects. It isn't available on Enterprise plans.

If you don't see the **Move to project** option in a cloud session's sidebar menu, check the **Move** submenu. To move the session into a new project, choose **Move to project**, type a name for the project, select **Create**, and confirm.
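
Which menu options a cloud session can offer depends on your plan. The sketch below restates the plan rules on this page as a lookup. The function name is hypothetical, and it assumes Projects are already on for your account. It shows what a plan allows, not what every session's menu will display.

```python
# Team and Enterprise plans don't have Continue in project.
CONTINUE_PLANS = {"Pro", "Max", "Ultra"}
# Enterprise plans don't have Move to project.
MOVE_PLANS = {"Pro", "Max", "Ultra", "Team"}


def options_for_cloud_session(plan: str) -> list:
    """Hypothetical helper. Assumes Projects are on for the account."""
    options = []
    if plan in CONTINUE_PLANS:
        options.append("Continue in project")
    if plan in MOVE_PLANS:
        options.append("Move to project")
    # With neither option, describe the work or push the branch yourself.
    return options or ["bring the work in yourself"]


print(options_for_cloud_session("Team"))  # ['Move to project']
print(options_for_cloud_session("Enterprise"))  # ['bring the work in yourself']
```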

#### Find or delete a moved chat or session

When you use the **Move to project** option on a chat or [cloud session](/docs/en/claude-code-on-the-web), a new thread in the project starts from a copy and the original is archived:

* **A chat**: the thread includes the chat's messages and files. You find the original under **Archived** in your chats list, where you can delete it but can't unarchive it.
* **A cloud session**: the thread includes the session's messages and the files you attached, but not work that Claude hasn't pushed to the repository. You find the original with your [archived sessions](/docs/en/claude-code-on-the-web#find-an-archived-session), where you can delete or unarchive it.

> [!WARNING]
>
> The archived original is deleted automatically no sooner than 14 days after the move, and the thread stays in the project. Some originals aren't deleted automatically, including anything you moved before you first saw a 14-day notice in the move dialog.
>
> You can't stop the 14-day deletion for a chat. To keep a cloud session, unarchive the original within 14 days of the move.

If you delete the project, or choose **Delete** in the thread's menu, the archived chat or cloud session is usually deleted too. If it's still in your archive, delete it there. If you delete only the original, the thread and its files stay in the project.

If you delete the thread, the project conversation and other threads keep what Claude already read from it.
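
To work out how long you have to keep an archived original, count 14 days from the move. This sketch uses hypothetical function names and a sample date. It assumes whole calendar days and treats day 14 as too late, which is the cautious reading because this page doesn't give an exact cutoff time.

```python
from datetime import date, timedelta

RETENTION = timedelta(days=14)


def earliest_deletion(moved_on: date) -> date:
    """First date the archived original could be deleted automatically."""
    return moved_on + RETENTION


def can_still_keep(kind: str, moved_on: date, today: date) -> bool:
    # Only a cloud session can be unarchived; a moved chat can't.
    # Assumption: day 14 itself counts as too late.
    return kind == "cloud session" and today < earliest_deletion(moved_on)


moved = date(2025, 3, 1)  # hypothetical move date
print(earliest_deletion(moved))  # 2025-03-15
print(can_still_keep("cloud session", moved, date(2025, 3, 10)))  # True
print(can_still_keep("chat", moved, date(2025, 3, 10)))  # False
```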

#### Move a local session from the desktop app

To move a local session into a project as a thread, use the session's menu in the desktop app. If the session has a worktree, first see [Keep uncommitted changes when a session is archived](/docs/en/desktop#keep-uncommitted-changes-when-a-session-is-archived). Then open the menu and choose the **Move to project** option if you see it there or in the **Move** submenu.

When you move a local session, the app copies part of it and archives the original:

* **What moves**: your messages, including anything you pasted, Claude's replies, and details such as the session's title, folder path, remote host, and tool names. Files that you attached can move too, apart from code and text files in the session's folder. The app also sends the repository's address and any remote host name to Anthropic when you open the menu and when you move the session.
* **What doesn't move**: tool output and the folder's code and text files. To bring your code, [push the branch and add the repository](#bring-work-into-a-project-yourself) before you move the session. After the move, tell Claude the branch name.
* **The original session**: the app archives it, but can leave it open if part of it couldn't be moved. Deleting the thread or project doesn't delete it.
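
Because the folder's code doesn't move with the session, it's worth confirming that everything is committed and pushed first. This is a minimal sketch, assuming the folder is a git repository and `git` is on your `PATH`. The function names and messages are hypothetical.

```python
import subprocess
from typing import Optional


def describe(status: str, ahead: Optional[int]) -> list:
    """Turn git output into a list of things a thread wouldn't see."""
    problems = []
    changed = len(status.splitlines())  # porcelain output has one line per path
    if changed:
        problems.append(f"{changed} uncommitted or untracked path(s)")
    if ahead is None:
        problems.append("no upstream branch to compare against")
    elif ahead:
        problems.append(f"{ahead} unpushed commit(s)")
    return problems


def unpushed_work(folder: str) -> list:
    """Hypothetical pre-move check for a git repository."""
    base = ["git", "-C", folder]
    status = subprocess.run(
        base + ["status", "--porcelain"], check=True, capture_output=True, text=True
    ).stdout
    # This command exits nonzero when the branch has no upstream.
    count = subprocess.run(
        base + ["rev-list", "--count", "@{upstream}..HEAD"],
        capture_output=True,
        text=True,
    )
    ahead = int(count.stdout) if count.returncode == 0 else None
    return describe(status, ahead)


# Sample output: one modified file, one untracked file, two unpushed commits.
print(describe(" M app.py\n?? notes.txt\n", 2))
```

An empty list from `unpushed_work` means the folder has no local changes and no commits ahead of its upstream branch.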

### Set up GitHub access

Most GitHub setup happens once, not per project. You connect your GitHub account to Claude once, and the Claude GitHub App is installed once per repository, or once for a whole GitHub organization if you give it all repositories. Come back to these steps when you add a repository that the Claude GitHub App doesn't cover yet or that belongs to a GitHub organization that enforces SSO.

**1. Connect your GitHub account**

If you haven't used claude.ai/code before, your first visit walks you through connecting GitHub; see [Connect GitHub](/docs/en/web-quickstart#connect-github). Otherwise use one of the [GitHub authentication options](/docs/en/claude-code-on-the-web#github-authentication-options).

**2. Install the Claude GitHub App on the project's repositories**

Install the [Claude GitHub App](https://github.com/apps/claude) and grant it the repositories the project will use. On a repository owned by a GitHub organization, only an organization owner can complete the install; if you aren't one, GitHub sends the owner an install request and the project can't use the repository until they approve it.

**3. Authorize SSO for organizations that enforce it**

If a GitHub organization enforces SAML SSO, [sign in to it with SSO on GitHub](https://docs.github.com/en/enterprise-cloud@latest/apps/using-github-apps/saml-and-github-apps), then reconnect GitHub. Until you do, that organization's private repositories don't appear in the **New project** dialog or **Project settings > Environment**.

When one of these steps is incomplete, the **New project** dialog and the project page name the missing step and link to where you finish it. Finish the step there, then click **Check again** if the dialog offers it. If a repository is still missing from the list afterward, open the Claude GitHub App's installation on GitHub, at [github.com/settings/installations](https://github.com/settings/installations) for a personal account, and confirm the repository is listed under **Repository access**. For the error messages a thread or the project reports when access is still wrong, see [Repository access errors](#repository-access-errors).
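
One cause to rule out is that your GitHub account lacks push access. The sketch below asks GitHub's REST API for the repository and reads `permissions.push` from the response. It assumes a token for the connected account is in a `GITHUB_TOKEN` environment variable, and the function names are hypothetical. It doesn't check whether the Claude GitHub App is installed.

```python
import json
import os
import urllib.error
import urllib.request


def has_push(repo_json: dict) -> bool:
    """Read the push flag from a repository response."""
    return bool(repo_json.get("permissions", {}).get("push"))


def check_push_access(owner: str, repo: str) -> bool:
    """Hypothetical helper: can the token's account push to owner/repo?"""
    request = urllib.request.Request(
        f"https://api.github.com/repos/{owner}/{repo}",
        headers={
            "Accept": "application/vnd.github+json",
            # Assumption: GITHUB_TOKEN belongs to the account you connected.
            "Authorization": f"Bearer {os.environ['GITHUB_TOKEN']}",
        },
    )
    try:
        with urllib.request.urlopen(request, timeout=10) as response:
            return has_push(json.load(response))
    except urllib.error.HTTPError as error:
        if error.code == 404:  # missing, or not visible to this token
            return False
        raise


# Sample response fragment for an account with read-only access.
print(has_push({"permissions": {"pull": True, "push": False}}))  # False
```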

## Work in a project

Give Claude work through the project conversation: tasks one at a time or several at once, plus updates and loose thoughts as they come up. Claude routes each message, and threads do the work and report back.

### Your first batch

Before you send a new project a batch of work, set it up so the first threads come back the way you want:

1. [Write project instructions](#write-project-instructions): the brief every thread starts from, such as which branch to target, how a thread checks its work, and what needs your go-ahead.
2. Send one small piece of the real work, or start one of the threads Claude suggested if it offered any. When the thread finishes, open it to see how it reports back and what it did on its branch. If it assumed something wrong or couldn't reach what it needed, [Threads guessed or stalled instead of asking](#threads-guessed-or-stalled-instead-of-asking) covers where to fix that.
3. Check the model and effort for new threads in the **Threads** setting in **Project settings > General**. To use a different model for one task or thread, see [Choose models and let Claude manage context](#choose-models-and-let-claude-manage-context).
4. Ask Claude to [propose threads before starting them and to run a few at a time](#tune-how-claude-runs-a-project), and drop those limits once a few threads come back the way you want.

### Send work and read results

Claude decides where each message you send in the conversation goes:

* A quick question usually gets an answer in the conversation.
* New work goes to a new thread or to a thread already working in that area, and Claude tells you which. Each new thread shows up in the conversation, where you can click it to open it.
* Several unrelated tasks in one message become separate threads.

If Claude routes something differently than you wanted, say so. [Tune how Claude runs a project](#tune-how-claude-runs-a-project) lists things you can tell it, such as reusing an existing thread for follow-ups or answering in place instead of starting a thread.

A thread's full results stay in the thread, so open the thread to read them. Files a thread produced are also in the project's [**Context** tab](#see-what-needs-you-in-overview).

Sometimes Claude proposes threads instead of starting them, in a **Suggested threads** list. Click the arrow on a suggestion to start that thread. When several are listed, a button under the list starts all of them.

### Review a thread's pull request

When a cloud thread changes code, it does the following unless you tell it otherwise:

* **Branch**: works on a new branch, started from the repository's default branch.
* **Pull request**: opens one when you ask, and can open one on its own for a bug fix or another concrete change.
* **After it opens**: watches the pull request with [auto-fix](/docs/en/claude-code-on-the-web#auto-fix-pull-requests) turned on, whether or not auto-fix is on for your other cloud sessions. It pushes fixes when CI fails, addresses review comments, and replies in the thread when checks pass and the pull request is ready for you.

To change when threads open pull requests, for example only when you ask, or which branch they start from, say so in the task or in [project instructions](#write-project-instructions).

### See what needs you in Overview

The Overview pane beside the conversation tracks the project's threads. It's already open the first time you open a new project. To reopen it after you close it, click the side panel button at the top right of the project. While the pane is closed, the button shows a dot when a thread is waiting on you.

In the desktop app, a notification appears by default when Claude posts in the conversation, a thread hits an error, or a thread needs your input. None appears while you're viewing the project. To also get one each time a thread finishes a turn, or to turn notifications off for a project, choose **Notifications** in the project's sidebar menu. In a browser, check for the dot on the side panel button.

The pane's **Threads** tab groups threads by state:

| Group | What's in it |
| :- | :- |
| **Ready for review** | Threads whose pull request is open and awaiting review |
| **Waiting on you** | Threads that need your reply or approval, or that failed |
| **Working** | Threads still running |
| **Landing** | Threads whose pull request is queued to merge, or approved with auto-merge on |
| **Idle** | Threads that finished and aren't waiting on anything |
| **Resolved** | Threads marked done: by you from the thread's menu, by Claude once you've taken the last step (such as merging the pull request), or automatically after a week with no activity. You can reopen a thread from its menu |

Open the project's files and scheduled tasks in the pane:

* **Context**: the files and folders you added and the files that threads produced. Click the **Context** tab beside **Threads**.
* **Scheduled tasks**: the [cloud scheduled tasks](/docs/en/routines) Claude set up from this project. Click the **+** after the tabs and select **Scheduled tasks**.

### Get project notifications on your phone

To be notified when one of your project's [threads](#how-a-project-is-organized) asks you a question, open **Settings > Notifications** in the [Claude mobile app](/docs/en/mobile) and turn on the **Projects** setting.

If no notification arrives, try the following:

* Turn the **Projects** notification setting off and on again.
* In the project's **Project settings > Notifications** at [claude.ai/code](https://claude.ai/code), set **Phone and web** to **Only when I'm needed**.
* Switch to another browser tab or app on your computer. Your phone might not be notified of new questions while you're using the project there.

### Open a thread when you need control

Click a thread in the conversation or its row in the **Threads** tab to open the thread in the Overview pane. From there you can:

* Read Claude's messages and see what the thread is working on now.
* Steer the task by writing in the thread's own message box. A message there goes straight to that thread, while a follow-up in the project conversation reaches it only when Claude matches the follow-up to that thread.
* Answer a permission prompt the thread is waiting on.
* Interrupt the thread with **Stop**, which replaces the send button while the thread is working.

### Choose models and let Claude manage context

Set the model and [effort level](/docs/en/model-config#adjust-effort-level) for new threads, and the model for the project conversation, in **Project settings > General**:

* **Threads**: the model and effort for new threads. To use a different model for one task, ask for it in the task; for a thread already running, use that thread's model picker.
* **Coordinator**: the model for Claude in the project conversation.

Threads [compact](/docs/en/glossary#compaction) automatically, and the conversation works from recent messages, recent threads, and project memory rather than its full history. Put anything Claude should remember in [project memory](#give-a-project-standing-context). If one thread outgrows its context, it shows [Claude ran out of context on this turn](#context-limit).

### Tune how Claude runs a project

Tell Claude in the conversation how many threads to run at once, when to post updates, and when to open pull requests. If Claude is coordinating in a way you don't want, say so. For example, you can say:

* "Propose threads and wait for my go-ahead before starting them" or "Start these now without asking me to confirm"
* "Run at most two threads at a time" or "Reuse an existing thread for follow-ups in the same area"
* "Post shorter updates" or "Only post when something finishes or is blocked"
* "Give me a status update on every thread"
* "Do this task with a smaller model"
* "Don't open a pull request until I've seen the plan"
* "Tell me what's wrong in these repositories and don't fix anything yet", when you want to go through the findings before any of them becomes a thread
* "Answer that here instead of starting a thread", when Claude starts a thread for something you meant as a quick question

Claude saves preferences like these to [project memory](#give-a-project-standing-context) on its own and follows them in later cloud threads. They're instructions Claude keeps to, not enforced settings, so a thread limit you give this way isn't a hard cap. Add a preference to project instructions when you want it worded exactly and applied to every thread from the start.

### Unblock a thread waiting on approval

When a thread needs your approval, the prompt is inside that thread and the thread waits until you answer it. If you tell Claude in the project conversation to proceed, the thread keeps waiting.

Threads run in [auto mode](/docs/en/permission-modes#eliminate-prompts-with-auto-mode) when it's available, so most tool calls run without asking you. Cloud threads don't read [permission rules](/docs/en/permissions) from a repository's `.claude/settings.json`, so you rely on auto mode and on the approvals you give.

### Run a thread on your own computer

Some tasks need something only your computer has, such as a local database, a device emulator, or an API behind your VPN. For a task like that, ask Claude to run its thread on your computer. When Claude starts it as a [Remote Control](/docs/en/remote-control) session, that thread is a Claude Code session in a folder on your computer.

Compared with a cloud thread, a thread that runs through Remote Control:

* Works with the files, tools, MCP servers, and Claude Code settings on that machine, including its hooks and permission rules, instead of the project's cloud environment.
* Can [run your app in the iOS Simulator pane](/docs/en/desktop-ios-simulator#test-your-ios-app-from-projects). To use the simulator pane, turn on Remote Control from the Claude desktop app on a Mac.
* Starts with the project's instructions, but not with its memory files loaded.
* Runs only while that computer is awake with Remote Control turned on.

On Team and Enterprise plans, [Remote Control must be on for the organization](/docs/en/remote-control#requirements), and an [Owner](/docs/en/server-managed-settings#access-control) turns it on.

**1. Connect the folder**

On the computer that has the folder the task needs, make it available through Remote Control in one of two ways. Both need Claude Code v2.1.302 or later on that computer.

* **In the Claude desktop app**: set the [Remote Control dropdown](/docs/en/desktop#choose-what-remote-control-does) to **Continue and start new sessions** or **Only start new sessions**. Add the folder to the **Folders** list in the app's settings. Threads can run on this computer while the app is open. If you don't see the dropdown, connect from a terminal instead.
* **In a terminal**: run `claude remote-control` in the folder and leave it running. In a git repository, add `--spawn worktree` to give each thread there its own [worktree](/docs/en/worktrees) instead of the folder itself.
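
The terminal route can be sketched as a small helper that checks the version requirement and adds `--spawn worktree` only inside a git repository. The function names `version_at_least` and `connect_folder` are hypothetical, and the sketch assumes `claude --version` prints the dotted version number as its first word.

```shell theme={null}
# Hypothetical helper: succeeds when dotted version $1 is at least $2.
version_at_least() {
  awk -v have="$1" -v need="$2" 'BEGIN {
    split(have, h, "."); split(need, n, ".")
    for (i = 1; i <= 3; i++) {
      if (h[i] + 0 > n[i] + 0) exit 0
      if (h[i] + 0 < n[i] + 0) exit 1
    }
    exit 0
  }'
}

# Hypothetical helper: runs in a subshell so cd doesn't affect your shell.
connect_folder() (
  cd "$1" || exit 1
  # Assumption: the version number is the first word of the output.
  have=$(claude --version | awk '{ print $1; exit }')
  if ! version_at_least "$have" 2.1.302; then
    echo "Claude Code $have is older than 2.1.302" >&2
    exit 1
  fi
  if [ "$(git rev-parse --is-inside-work-tree 2>/dev/null)" = true ]; then
    claude remote-control --spawn worktree  # one worktree per thread
  else
    claude remote-control                   # threads share the folder
  fi
)
```

Run it with the folder's path, such as `connect_folder ~/code/payments-api` (an example path), and leave that terminal open.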

**2. Ask for the task**

In the project conversation, choose **Work locally** from the **+** menu, or **Work in a local folder** in the desktop app, and write what you want done. You can also say in the message that the task should run on your computer.

**3. Allow the folder if Claude asks**

For a folder outside **Folders Claude can use without asking** in **Project settings > Environment**, Claude answers with an **Allow Claude to work in a folder on your computer** card. If the card lists several folders, pick one.

Two threads working in one folder at the same time can overwrite each other's changes. If the folder is a git repository, you can turn on **Worktree** in the folder's options to give this thread its own worktree instead. Then click **Allow once** on the card.

The thread runs in [auto mode](/docs/en/permission-modes#eliminate-prompts-with-auto-mode), so Claude runs commands and edits files in that folder without asking you each time. If auto mode is unavailable or turned off in that computer's Claude Code, the thread runs without it, and any permission prompt it raises waits for your answer in the thread, as [Unblock a thread waiting on approval](#unblock-a-thread-waiting-on-approval) describes.

To run the thread in another mode, start `claude remote-control` with [`--settings`](/docs/en/remote-control#start-a-remote-control-session) and a file that sets [`disableAutoMode`](/docs/en/settings-reference#disableautomode) to `"disable"`. Then [`permissions.defaultMode`](/docs/en/permission-modes#start-in-a-different-mode), in that file or in that computer's settings, can pick another mode, such as `default`, `plan`, or `dontAsk`.
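
A minimal sketch that starts threads in `plan` mode, assuming `disableAutoMode` is a top-level key and `defaultMode` sits under `permissions`, as the setting names suggest. The function name `start_in_plan_mode` and the default file path are hypothetical.

```shell theme={null}
# Hypothetical helper: writes a settings file, then starts Remote Control with it.
start_in_plan_mode() {
  # Hypothetical default path; pass another path as the first argument.
  settings=${1:-"$HOME/remote-plan-settings.json"}
  # Assumption: disableAutoMode is top level, defaultMode is under permissions.
  cat > "$settings" <<'EOF'
{
  "disableAutoMode": "disable",
  "permissions": { "defaultMode": "plan" }
}
EOF
  claude remote-control --settings "$settings"
}
```

Run it from the folder you want to connect. To use `default` or `dontAsk` instead, change the `defaultMode` value.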

While the thread runs, a laptop icon in its header shows whether your computer is connected. Click it to see which folder the thread is using or to turn the connection off. The thread pauses while that computer is asleep, and stops if the desktop app or `claude remote-control` quits.

* **To get the thread going again**: see [Lost contact with your folder](#lost-contact-with-your-folder)
* **To keep the computer from sleeping on its own**: in the desktop app, set the **Keep computer awake for Claude Code** dropdown to **While Remote Control is on** in **Settings > Code** or **Settings > Claude Code**

### Message another project

Claude in one project can message Claude in another of your projects, to pass on a decision, ask a question, or hand over work. Messages between projects are available on Pro, Max, and Ultra plans. On Team and Enterprise plans, an [Owner](/docs/en/server-managed-settings#access-control) first needs to turn on the **Messages between projects** setting at [**Organization settings > Projects**](https://claude.ai/admin-settings/projects).

In the project conversation, say what to send and name the project it goes to. For example:

* "Tell my Payments API project that the v2 endpoint is live"
* "Ask my Docs site project which pages still mention the old endpoint"
* "Send this stack trace to my Mobile app project and ask for a fix"

The first time you message a project, Claude shows you the message and asks before sending it:

* **Allow once**: sends this message
* **Always allow**: sends this message and lets the two projects message each other from then on
* **Deny**: doesn't send the message

If Claude in the other project replies, the reply appears in the conversation you sent the message from.

#### Stop messages between projects

At claude.ai/code or in the desktop app, open **Project settings > General** and turn off **Let this project and other projects message each other**. This also clears the project's **Always allow** choices for messages.

### Let Claude read another project

If you turn on access to one of your projects, Claude in all your other projects can read its [project conversation](#how-a-project-is-organized), threads, files, and instructions. In some cases it can also read the [project memory](#give-a-project-standing-context). Claude can stop, rename, archive, or restore the project's threads too. Access is available on Pro, Max, and Ultra plans and is off for each project by default.

To have Claude read another project, name it in the project conversation and say what you need, such as "Check my Payments API project for how it handles retries". Claude then asks for access. If you select **Always allow**, you turn on that project's **Let Claude access this project from elsewhere** setting. Claude in all your other projects can then access that project until you turn the setting off.

#### Turn Claude's access to a project on or off

At claude.ai/code or in the desktop app, open **Project settings > General** in the project you want Claude to read, and turn **Let Claude access this project from elsewhere** on or off. When it's on, [Claude Duet](https://support.claude.com/en/articles/17631495-get-started-with-claude-duet) can access the project too.

If you allow access to a project in Claude Duet, Claude in your other projects can access it too, unless you turned that project's setting off.

#### Limit what Claude Duet's Access all my projects switch opens

If you turn on the **Access all my projects** switch in Claude Duet's settings, Claude in your projects can access your other projects. That includes projects whose **Let Claude access this project from elsewhere** setting shows as off because you haven't changed it or because you turned off access to them in Claude Duet. If you turn the switch off later, the projects it opened stay open.

To keep the switch from opening a project to your other projects, turn off that project's **Let Claude access this project from elsewhere** setting. If the setting already shows as off, turn it on and then off again. Claude Duet then loses access too.
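
These rules can be summarized as a small decision table. This is one reading of the behavior described here, not how access is implemented; the function name `other_projects_can_access` and the state labels are hypothetical.

```shell theme={null}
# Hypothetical model of the access rules; all labels are made up for illustration.
# $1: how the project's setting reached its current state
# $2: "yes" if the Access all my projects switch is on or already opened the project, else "no"
other_projects_can_access() {
  case $1 in
    on | allowed-in-duet) echo yes ;;      # access was granted directly
    off-in-settings) echo no ;;            # you turned the project setting off yourself
    unchanged | off-in-duet) echo "$2" ;;  # shows as off, but the switch decides
    *) echo "unknown state: $1" >&2; return 1 ;;
  esac
}
```

Under this reading, only `off-in-settings` keeps a project closed regardless of the switch, which is why a setting that merely shows as off has to be turned on and off again.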

## Give a project standing context

Project memory, project instructions, and the project's repositories, files, and environment carry context across threads. You set each one once.

| Context | What it carries | How you set it |
| :- | :- | :- |
| Project memory | Notes Claude keeps about the project, such as requirements, decisions, and pitfalls, stored as files | Ask Claude in the project conversation or any cloud thread to remember a requirement, a decision, or a pitfall, or to forget one. Read the files, or delete any except `MEMORY.md`, in **Project settings > Memory** |
| Project instructions | Text sent to each new thread and to Claude in the project conversation. [Write project instructions](#write-project-instructions) covers what to put in it | **Project settings > General > Project instructions**, or ask Claude to change the instructions |
| Repositories, files, and environment | The repositories every cloud thread clones, the folders and files it can read under `/mnt/project-files`, and the cloud environment it runs in | Repositories and environment in **Project settings > Environment**, or ask Claude in the conversation to add a repository to the project. [Files and folders](#add-files-and-folders) in the project's [**Context** tab](#see-what-needs-you-in-overview) |

> [!NOTE]
>
> Project memory is separate from the [auto memory](/docs/en/memory#auto-memory) of your local sessions.

Each cloud thread also reads the `CLAUDE.md` files in the project's repositories when it starts. Put instructions about a repository in its `CLAUDE.md`, and notes about the project in project memory.

For Claude to read and save project memory, memory must be on in claude.ai. If it's off:

1. Turn on memory in your [claude.ai settings](https://claude.ai/settings/capabilities?highlight=memory).
   * If you're on a Team or Enterprise plan and can't turn it on, ask an [Owner](/docs/en/server-managed-settings#access-control) to allow memory for [your organization](https://claude.ai/admin-settings/capabilities) or [your role](https://claude.ai/admin-settings/roles).
2. [Restart Claude](#claude-hasnt-responded).
3. Start a new thread.

### Write project instructions

Project instructions are the brief every new thread starts from. Click the gear in the project header to open **Project settings**, then go to **General > Project instructions**. A useful brief covers:

* What the project is for
* Where the work happens: which repositories, which branch to start from, how to name pull requests
* How a thread checks its own work before calling it done
* What to do when something it needs is missing
* What needs your go-ahead first

For example:

```text theme={null}
This project holds p95 latency for the payments API under 200 ms: profiling, query and caching fixes, and the dependency upgrades that come with them, in the payments-api repository.

- Branch from main and open one draft pull request per thread.
- Before you call work done, run `make test` and `make lint` and paste the summary lines in your final message.
- If you can't reach something you need, such as a repository, a secret, an API, or a connector, say exactly what's missing in your first message and stop. Don't substitute, mock, or guess.
- Don't merge, force-push, or change CI configuration without asking me in the thread.
```

Rules about one repository, such as its build commands, belong in that repository's `CLAUDE.md`, which every cloud thread reads when the repository is part of the project. When you correct a thread once work is underway, also tell Claude to remember the correction: it goes into [project memory](#give-a-project-standing-context), and later cloud threads start with it.
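
As a sketch of the repository side of that split, this appends build rules to a repository's `CLAUDE.md`. The function name `add_repo_rules` is hypothetical, and it assumes the repository has the `make test` and `make lint` targets from the example brief.

```shell theme={null}
# Hypothetical helper: appends a build section to $1/CLAUDE.md, creating the file if needed.
add_repo_rules() {
  # Assumption: the repository's Makefile defines test and lint targets.
  cat >> "$1/CLAUDE.md" <<'EOF'

## Build and test

- Run the tests with `make test`.
- Run the linter with `make lint`.
EOF
}
```

Cloud threads work from a clone, so commit and push the file before you expect a new thread to read it.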

### Decide which repositories to add

Every cloud thread starts with the code and `CLAUDE.md` of the repositories you add to the project, but [not their `.mcp.json` servers or `.claude/settings.json` hooks, permission rules, and `env`](#what-threads-pick-up-from-your-repositories). Repositories you don't add are still within reach: a cloud thread can add one to itself when its task needs it. Most projects use both approaches:

* **Add it to the project**, in the **New project** dialog, in **Project settings > Environment**, or by asking Claude in the conversation to add it to the project. Every cloud thread from then on clones it and starts with its `CLAUDE.md` loaded, whether or not the task touches it.
* **Leave it off and let threads add it when needed.** A cloud thread whose task needs a repository the project doesn't have can add it to itself, and a note in the thread says it was added to this thread only. The clone happens partway through the task, so the thread didn't have that repository's `CLAUDE.md` when it started. The next thread starts without the repository. A repository added this way needs the same [prerequisites](#check-the-prerequisites) as a project repository: the Claude GitHub App installed on it and push access from your GitHub account.

A project doesn't need a repository at all. Its cloud threads can still research, write documents, and write and run code in their own sandbox, and they deliver files to the project's **Context** tab. Any of them can add a repository to itself when a task calls for one.

For a project that spans many repositories, such as one feature with server, web, mobile, and desktop code, add the one or two repositories nearly every task touches and name the others in [project instructions](#write-project-instructions) so Claude knows where the rest of the code lives. Cloud threads then start small and pull in the other repositories only for the tasks that need them.

### Add files and folders

To give threads files and folders to read, add them in the **New project** dialog's **Context** field, or afterward in the project's [**Context** tab](#see-what-needs-you-in-overview). These limits apply to what you add:

* **Files you upload at claude.ai/code or in the desktop app**: up to 1,000 files and 2 GB at a time, with a single file up to 480 MB.
* **Folders you upload**: hidden files and `node_modules` aren't added. A project holds up to 10 folders, counting uploaded folders and Google Drive folders together. Single files don't count toward that limit.
* **Changes after upload**: uploads are copies, so a change you make on your computer afterward doesn't reach the project until you upload the file again and choose **Replace** when asked about the existing name.
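
To estimate whether a folder fits before you upload it, a check along these lines can help. The function name `check_upload` is hypothetical. The sketch leaves out hidden files and `node_modules`, which aren't added, and compares sizes in decimal units (1 GB is 10^9 bytes), the stricter reading of GB and MB.

```shell theme={null}
# Hypothetical helper: prints file count, total bytes, and largest file in bytes.
# Returns 1 if the folder exceeds 1,000 files, 2 GB total, or 480 MB for one file.
check_upload() {
  # Leave out hidden files and node_modules, which aren't added.
  find "$1" -mindepth 1 -name node_modules -prune \
    -o -type f ! -name '.*' -exec sh -c 'wc -c < "$1"' sh {} \; |
    awk '{ n++; total += $1; if ($1 > max) max = $1 }
      END {
        printf "files=%d total=%.0f largest=%.0f\n", n, total, max
        # Decimal units, the stricter reading of GB and MB.
        exit (n > 1000 || total > 2e9 || max > 480e6)
      }'
}
```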

### What threads pick up from your repositories

A cloud thread starts with each repository's `CLAUDE.md` instructions and can load its skills, agents, and commands. It doesn't pick up `.mcp.json` servers or the hooks, permission rules, and `env` in `.claude/settings.json`.

| In each repository | In a cloud thread |
| :- | :- |
| `CLAUDE.md`, `.claude/CLAUDE.md`, and `.claude/rules/` at the repository root | Loaded from every repository when the thread starts. [Path-specific rules](/docs/en/memory#path-specific-rules) don't load at the start |
| Skills, agents, and commands under `.claude/` | Loaded from every repository, except in [threads that skip them](#threads-that-skip-repository-skills) |
| MCP servers in `.mcp.json` | Not loaded. Use the connectors on your claude.ai account instead, as [Get skills, plugins, connectors, and tools into threads](#get-skills-plugins-connectors-and-tools-into-threads) describes |
| Permission rules in `.claude/settings.json` | Not applied. Approve tool calls inside the thread, as [Unblock a thread waiting on approval](#unblock-a-thread-waiting-on-approval) describes, or [run the thread as a Remote Control session](#run-a-thread-on-your-own-computer) |
| Hooks in `.claude/settings.json` | Not run. To use your hooks, [run the thread as a Remote Control session](#run-a-thread-on-your-own-computer) |
| `env` in `.claude/settings.json` | Not applied. To give shell commands an environment variable, set it in the [cloud environment](#choose-an-environment-for-threads) |
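
The table can be turned into a quick audit of a local checkout. This sketch only tests which paths exist; the function name `audit_repo` is hypothetical, and it assumes skills, agents, and commands live in `.claude/skills`, `.claude/agents`, and `.claude/commands`.

```shell theme={null}
# Hypothetical helper: reports how a cloud thread treats the paths found in repository $1.
audit_repo() {
  repo=${1:-.}
  for p in CLAUDE.md .claude/CLAUDE.md .claude/rules; do
    if [ -e "$repo/$p" ]; then echo "loaded at start: $p"; fi
  done
  # Assumption: these are the directory names under .claude/.
  for p in .claude/skills .claude/agents .claude/commands; do
    if [ -e "$repo/$p" ]; then echo "loaded unless skipped: $p"; fi
  done
  if [ -e "$repo/.mcp.json" ]; then echo "not loaded: .mcp.json"; fi
  if [ -e "$repo/.claude/settings.json" ]; then
    echo "hooks, permission rules, env not applied: .claude/settings.json"
  fi
}
```

It doesn't look inside `.claude/rules`, so it can't tell path-specific rules from the ones that load at the start.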

#### Threads that skip repository skills

A cloud thread doesn't load its repositories' skills, agents, or commands in cases such as these:

* **Older thread**: if the thread started before October 1, 2026, ask Claude to start a new one
* **Repository name that starts with a dot**: if the thread started before December 8, 2026 and a repository name other than `.github` or `.permissions` starts with a dot, ask Claude to start a new thread
* **Self-hosted environment**: [add your skills, agents, and commands to the runner image](/docs/en/self-hosted-environments-configuration#how-each-session’s-config-is-assembled)
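
The date and name cases can be sketched as a check on a thread's start date and repository names. The function name `skill_skip_reason` is hypothetical, it assumes a `YYYY-MM-DD` date, and it covers only those two cases.

```shell theme={null}
# Hypothetical helper. $1: start date (assumed YYYY-MM-DD); remaining args: repository names.
skill_skip_reason() {
  started=$(printf '%s\n' "$1" | sed 's/-//g')  # 2026-11-02 becomes 20261102
  shift
  if [ "$started" -lt 20261001 ]; then
    echo "older thread"
    return
  fi
  if [ "$started" -lt 20261208 ]; then
    for name in "$@"; do
      case $name in
        .github | .permissions) ;;  # exempt names
        .*) echo "dot-named repository: $name"; return ;;
      esac
    done
  fi
  echo "no date or name rule applies"
}
```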

### Choose an environment for threads

Every new cloud thread starts in the project's [cloud environment](/docs/en/cloud-environments). The environment sets which domains threads can reach, which environment variables they have, which network secrets are added to their requests, and what the setup script installs before Claude starts. Cloud threads use a default environment until you pick one in **Project settings > Environment**.

If cloud threads need to reach an internal API or a private package registry, or need a token your machine normally holds, change the environment rather than the project: see [Network access](/docs/en/cloud-environments#network-access), [Add network secrets](/docs/en/cloud-environments#add-network-secrets), and [Setup scripts](/docs/en/cloud-environments#setup-scripts).
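
To confirm that environment variables reached a thread, you could have it run a check like this sketch before starting work. The function name `require_env` and the variable names in the usage line are hypothetical, and it checks environment variables only, not network secrets.

```shell theme={null}
# Hypothetical helper: lists each named variable that isn't in the environment.
# Returns 1 if any is missing. Values are never printed.
require_env() {
  missing=0
  for name in "$@"; do
    if ! printenv "$name" >/dev/null; then
      echo "missing: $name"
      missing=1
    fi
  done
  return "$missing"
}
```

For example, `require_env API_BASE_URL REGISTRY_URL` names whichever of the two you still need to add to the environment.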

### Get skills, plugins, connectors, and tools into threads

Cloud threads don't have the skills, MCP servers, plugins, and tools installed only on your machine. A thread that Claude runs on your machine through [Remote Control](/docs/en/remote-control) uses what's installed there. To make skills, plugins, MCP servers, and tools available to cloud threads, do the following:

* Skills: enable them for your claude.ai account, and cloud threads load the [skills you enable there](/docs/en/skills#skills-in-cowork-and-cloud-sessions), apart from [some threads in a self-hosted environment](/docs/en/self-hosted-environments-configuration#how-each-session’s-config-is-assembled). For skills committed to a repository, see [What threads pick up from your repositories](#what-threads-pick-up-from-your-repositories).
* Plugins: enable them for your claude.ai account at [claude.ai/customize/plugins](https://claude.ai/customize/plugins), and the cloud threads that Claude starts load them.
* MCP servers: cloud threads get their MCP tools from the connectors on your claude.ai account, which are MCP servers you connect once at [claude.ai/customize/connectors](https://claude.ai/customize/connectors). [How connectors reach Claude Code](/docs/en/mcp#how-connectors-reach-claude-code) lists the rules for cloud sessions and the settings that turn connectors off.
* Command-line tools and packages: install them in the environment's [setup script](/docs/en/cloud-environments#setup-scripts).
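
For command-line tools, a setup script might use a helper like this sketch to install only what's missing. The function name `ensure_tool` is hypothetical, and it assumes the environment has `apt-get`, runs the script with permission to install packages, and can reach the package mirrors.

```shell theme={null}
# Hypothetical helper. $1: command to look for; $2: package that provides it.
ensure_tool() {
  if command -v "$1" >/dev/null 2>&1; then
    echo "$1 already installed"
  else
    # Assumption: apt-get is available and the script may install packages.
    apt-get update && apt-get install -y "$2"
  fi
}
```

Follow the definition with one call per tool, such as `ensure_tool rg ripgrep`, where the command and package names differ.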

To see which connectors a running cloud thread has at claude.ai/code, open the thread and select **Connectors** from the **+** menu beside its message box. Turning a connector off there removes it from that thread and saves that as your account default, so new threads and claude.ai chats start without it until you turn it back on. A cloud thread picks up a connector you add or reconnect after the next message you send it.

## Project settings reference

You change project settings at claude.ai/code or in the desktop app, not in `settings.json`. Open **Project settings** from **Settings** in the project's sidebar menu or from the gear in the project header.

Settings save as you change them; a text field you're editing, such as the goal or instructions, shows **Save changes** and **Discard** until you leave it.

| Setting | Section | What it controls |
| :- | :- | :- |
| Name and icon | General | The project's name and icon in the sidebar |
| Initial goal | Memory | The project's one-line goal |
| Coordinator | General | The model for Claude in the project conversation |
| Threads | General | The model and [effort level](/docs/en/model-config#adjust-effort-level) for new threads |
| Project instructions | General | [Standing rules](#give-a-project-standing-context) every new thread receives |
| Repositories in every thread | Environment | The repositories new cloud threads clone |
| Cloud environment | Environment | The [cloud environment](#choose-an-environment-for-threads) new cloud threads run in |
| Usage | Usage | [Token use](#usage-and-cost) by thread |
| Memory | Memory | The project's [memory files](#give-a-project-standing-context) |
| Continue threads automatically when usage limits reset | General | Whether a thread or the project conversation that [stops at a usage limit](#usage-limit-reached) continues on its own when the limit resets. On by default. |
| Let Claude access this project from elsewhere | General | Whether Claude in [your other projects](#read-another-project) can read this project and manage its threads. Off by default, unless you allowed access in Claude Duet. |
| Let this project and other projects message each other | General | Whether this project can [message your other projects](#message-another-project) and receive messages from them. On by default. |
| Restart Claude | Advanced | Restarts the project conversation when [Claude stops responding there](#claude-hasnt-responded) |
| Pause | Advanced | Pauses the project; see [Pause, archive, or delete a project](#pause-archive-or-delete-a-project) |

### Pause, archive, or delete a project

Use the **Pause** button in **Project settings > Advanced**, and the **Archive** and **Delete** options in the project's sidebar menu:

* **Pause**: interrupts the project conversation and every running cloud thread, and blocks new threads, scheduled task runs, and messages until you resume it. Click **Resume** in the same place or on the banner that replaces the project's message box; a paused thread continues when you send it a message after that.
* **Archive**: hides the project from the sidebar and archives its cloud threads, which stops any that were running or watching a pull request. Scheduled tasks in the project don't run while it's archived. To bring the project back, open it from the Projects page and click **Unarchive**, then tell Claude in the project conversation which work to pick up.
* **Delete**: removes the project along with its threads, its memory, and its files, and turns off the project's scheduled tasks. This can't be undone. Branches and pull requests the threads pushed to GitHub aren't affected.

After you pause or archive the project, a [thread on your computer](#run-a-thread-on-your-own-computer) keeps running. To stop that thread, click the laptop icon in its header and select **Disconnect**.

## Turn Projects on for your organization

To turn Projects on for a Team or Enterprise organization, an [Owner](/docs/en/server-managed-settings#access-control) needs to turn on three settings in this order: **Cloud sessions**, **Chat and Cowork unified**, and **Project coordinator**. On a Team plan, the **Project coordinator** setting can be on by default, and you can [turn it off](#turn-projects-off). Some organizations can't use Projects, so check the [organization and seat requirements](#organization-and-seat-requirements) before you start.

**1. Turn on Cloud sessions**

Go to [**Organization settings > Claude Code**](https://claude.ai/admin-settings/claude-code) and turn on the **Cloud sessions** setting.

**2. Turn on Chat and Cowork unified**

Go to [**Organization settings > Capabilities**](https://claude.ai/admin-settings/capabilities) and turn on **Chat and Cowork unified**, the setting for the [unified Claude experience](https://support.claude.com/en/articles/16761823-claude-cowork-and-chat-are-one-claude).

**3. Turn on Project coordinator**

Go to [**Organization settings > Projects**](https://claude.ai/admin-settings/projects) and turn on the **Project coordinator** setting. [Project coordinator](#how-a-project-is-organized) is the role Claude takes in a project.

![The Projects page of organization settings, showing the Project coordinator setting marked Beta with its toggle turned on.](https://mintcdn.com/claude-code/m8g1GCAfXOC2S2lu/images/projects-admin-coordinator-light.png?fit=max\&auto=format\&n=m8g1GCAfXOC2S2lu\&q=85\&s=88b5f523430e9211c50926447a6bb5c1)

To confirm Projects are on, go to [claude.ai/code/projects/browse](https://claude.ai/code/projects/browse) and check that it has a **New project** button.

For billing and data exports, see the Help Center article [Turn on the new version of projects for your Team or Enterprise organization](https://support.claude.com/en/articles/18672918-turn-on-the-new-version-of-projects-for-your-team-or-enterprise-organization).

### Organization and seat requirements

Projects aren't available to some organizations, including those that have:

* [HIPAA enabled](/docs/en/hipaa-setup)
* [Zero Data Retention](/docs/en/zero-data-retention)
* Customer-managed encryption keys (CMEK)
* Some [custom data retention](https://support.claude.com/en/articles/10440198-configure-custom-data-retention-controls-for-enterprise-plans) settings. If yours is one of them, you see "Projects isn't available for organizations with a custom data retention period" when you turn on the **Project coordinator** setting.

On Enterprise, members need a [seat type](https://support.claude.com/en/articles/13393991-purchase-and-manage-seats-on-enterprise-plans) other than **Lite**, such as **Standard** or **Chat**. To change a member's seat type, go to [**Organization settings > Members**](https://claude.ai/admin-settings/members).

### Give custom roles access to Projects

If your Enterprise organization uses [custom roles](https://support.claude.com/en/articles/13930452), a member on a custom role needs six permissions to use Projects. Turn the permissions on in the role at [**Organization settings > Roles**](https://claude.ai/admin-settings/roles):

* **Chat section**: **Chat**, **Code execution and file creation**, **Chat and Cowork unified**, and **Projects**
* **Claude Code section**: **Claude Code** and **Claude Code cloud sessions**. A member on a **Standard** or **Chat** seat needs these two permissions too.

When a custom role is missing one of the six permissions, you see an **On for some roles** caption beside the **Project coordinator** toggle at [**Organization settings > Projects**](https://claude.ai/admin-settings/projects). To add the missing permissions, select **Edit role access** beside the toggle.

If a role uses the **All generally available** option, also turn on the **Projects** permission in that role, because Projects are in beta.

### Members keep classic projects

After you turn Projects on, members keep their classic projects, the kind they already have in claude.ai chat and Cowork.

A member can upgrade a classic project they created from that project's page. Some projects, such as shared or archived ones, can't be upgraded.

After an upgrade, the member has two projects, the new one and the original:

* **The new project**: has copies of the original's instructions, files, and memory. Its `UPGRADE-NOTES.md` file lists anything that was skipped.
* **The original**: archived. The member can restore it from its page with the **Restore** button. The new project stays, and what they added to it isn't copied back.

### Turn Projects off

To turn Projects off, go to [**Organization settings > Projects**](https://claude.ai/admin-settings/projects) and turn off the **Project coordinator** setting. While it's off, members can still open, read, pause, archive, and delete their projects, but they can't send messages or start threads. In place of the message box, they see a message such as "Project coordinator is off for your organization. Ask your admin to turn it on."

[Cloud scheduled tasks](/docs/en/routines) in a project skip their runs while the **Project coordinator** setting is off.

#### Stop threads that are already running

When you turn the **Project coordinator** setting off, threads that are already running aren't interrupted. To stop them, ask members to do the following:

* **Cloud threads**: [pause their projects](#pause-archive-or-delete-a-project), then resume them after you turn the **Project coordinator** setting back on.
* **Threads on their own computer**: [quit the desktop app or `claude remote-control`](#run-a-thread-on-your-own-computer), whichever they connected the folder with.

## Usage and cost

A thread that stops at your plan's limit waits and by default continues on its own when the limit resets. Its work then counts against your next usage window. To keep threads from continuing, see [A thread hit the usage limit](#usage-limit-reached).

If you need more usage than your plan includes, [add usage credits to your subscription](/docs/en/costs#add-usage-credits-to-your-subscription). If you manage a Team or Enterprise organization, see [Manage costs for your organization](/docs/en/costs#manage-costs-for-your-organization) and the [Claude Enterprise consumption guide](https://support.claude.com/en/articles/14782391-claude-enterprise-consumption-guide).

### What draws on your plan

You reach your usage limits sooner with a project than with a single session, especially on a Pro plan.

Running threads, the project conversation, and threads watching a pull request each use your plan:

* **Running threads**: each is a full session, and several can run at once.
* **The conversation**: Claude uses its own tokens to read what threads report and decide what to do next.
* **Threads watching a pull request**: an idle thread wakes up and uses your plan again when CI fails or a review comment arrives on its pull request. To stop that, ask in the thread for it to stop watching the pull request.

An idle project uses your plan only when something wakes it, such as a scheduled task, a watched pull request, or a thread [waiting on a limit](#usage-limit-reached).

### See and reduce a project's usage

Open **Usage** in **Project settings** to see token use by thread and how much went to the project conversation. You can bring usage down in the following ways:

* When a thread has been idle longer than the [cache lifetime](/docs/en/prompt-caching#cache-lifetime), ask Claude to start a fresh thread for new work. The idle thread re-reads its whole conversation when a follow-up reaches it, so a fresh thread can use less.
* For work that doesn't need the largest model, [choose a smaller model](#choose-models-and-let-claude-manage-context), or a lower effort level for threads.
* Ask Claude in the project conversation to run fewer threads at a time, or to answer small questions itself instead of starting a thread.
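
The fresh-thread advice can be sketched as a rough comparison of uncached input tokens. The symbols are assumptions for illustration, and the model ignores output tokens and pricing: $H$ is the idle thread's conversation so far, $m$ is your new message, $S$ is the context a new thread starts with, and $R$ is what it must read again to catch up.

$$
T_{\text{idle}} \approx H + m, \qquad T_{\text{fresh}} \approx S + R + m
$$

The message $m$ appears on both sides, so under these assumptions a fresh thread uses less when $S + R < H$: the old conversation is long, and the new work depends on little of it.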

## How projects relate to other Claude Code features

Several Claude Code features let more than one session work at the same time, so parallel work alone isn't what sets a project apart. In a project, Claude starts and tracks the sessions for you, and each one starts from the same instructions. Here's how each neighboring feature relates to a project:

* **Claude Tag**: [Claude Tag](https://claude.com/docs/claude-tag/overview) is Claude in your team's Slack channels, on Team and Enterprise plans. Anyone in a channel can give it work, everyone in the channel sees and steers it, and it uses connections an admin set up for that channel.

  A project, by contrast, gets its work from you and uses your own GitHub access and connectors. [How Claude Tag differs from Cowork and Claude Code](https://claude.com/docs/claude-tag/concepts/how-it-works#how-claude-tag-differs-from-cowork-and-claude-code) has a side-by-side comparison.
* **Cloud sessions**: every thread is a [cloud session](/docs/en/claude-code-on-the-web) unless you let Claude run it on your machine. Either way, Claude starts and tracks it for you. You can also [bring the work of a cloud session you started yourself into a project](#start-from-an-existing-cloud-session).
* **Scheduled tasks**: when you ask for scheduled work in a project, Claude creates a [cloud scheduled task](/docs/en/routines) that runs as threads in that project and appears in its **Scheduled tasks** view. Scheduled tasks you create outside a project keep working on their own.
* **Remote Control**: [Remote Control](/docs/en/remote-control) connects claude.ai to a Claude Code session running on your machine. A project [uses it to run a thread on your computer](#run-a-thread-on-your-own-computer).
* **Local sessions and agent view**: a session you start yourself in your terminal or IDE stays outside your projects, though you can [bring its work into one](#start-from-an-existing-cloud-session). [Agent view](/docs/en/agent-view) is a screen for tracking several local sessions side by side, and you still start each one and give it its task yourself.
* **Worktrees**: a [worktree](/docs/en/worktrees) gives each local session its own working copy of a repository. Cloud threads don't need them: each clones its repositories into its own cloud sandbox and works on its own branch.
* **Agent teams**: an [agent team](/docs/en/agent-teams) is one terminal session that starts teammate sessions for a single task.
* **Subagents**: a [subagent](/docs/en/sub-agents) runs inside one session, does a side task in its own context window, and returns a summary to that session. A project's threads are whole sessions that Claude starts and that report back to the project conversation, and a thread can still use subagents for its own side tasks.

[Run agents in parallel](/docs/en/agents) compares these options side by side.
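
The difference between a worktree and a cloud thread's own clone can be sketched in plain Git. This is an illustration of the two isolation models, not the commands Claude runs in a sandbox. The function names and their arguments are hypothetical.

```shell
# Hypothetical helper: add a second working copy to an existing local repository.
# The new directory shares the repository's object store and refs.
# $1 = existing checkout, $2 = absolute path for the new copy, $3 = new branch
new_local_worktree() {
  git -C "$1" worktree add -b "$3" "$2"
}

# Hypothetical helper: make an independent clone and start a branch in it.
# The clone has its own .git directory, so its commits reach others only by a push.
# $1 = repository URL, $2 = target directory, $3 = new branch
new_isolated_clone() {
  git clone "$1" "$2" && git -C "$2" checkout -b "$3"
}
```

Both give a session its own files and branch. A worktree does it without a second copy of the history, while a separate clone shares nothing on disk with other sessions.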

### Classic projects

A classic project is the earlier kind of project in claude.ai chat and Cowork. It groups conversations and reference files, without threads or a [Project coordinator](#how-a-project-is-organized). To use or upgrade one, see [What are projects?](https://support.claude.com/en/articles/9517075-what-are-projects). If you're an Owner, see [Members keep classic projects](#members-keep-classic-projects).

## Limitations

* With a Claude account, projects are available at claude.ai/code, in the desktop app, and in the Claude mobile app. They aren't available in the terminal CLI, the VS Code extension, or the JetBrains plugin.
* Project threads are [cloud sessions](/docs/en/claude-code-on-the-web), or sessions on your own machine connected through [Remote Control](/docs/en/remote-control). [Security](/docs/en/security#cloud-execution-security) and [Data usage](/docs/en/data-usage) cover how cloud sessions are isolated and what's retained, and [Connection and security](/docs/en/remote-control#connection-and-security) covers how a thread on your machine connects and what's stored.
* A cloud thread's sandbox pauses between turns and resumes when the thread continues. If the sandbox can't be resumed, the thread continues from a fresh clone, so uncommitted changes can be lost. On long tasks, ask Claude to commit and push work in progress.
* A project belongs to one user. You can't share a project with another user.
* A thread belongs to one project. You can't move or copy a thread to another project, move it out to stand alone, or merge two projects into one. To bring work into a project, choose [**Move to project**](#move-into-a-project) for a chat or cloud session, or [**Continue in project**](#start-from-an-existing-cloud-session) if the session's menu shows that option instead.
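
Because a fresh clone contains only what was pushed, work in progress survives a lost sandbox only after both a commit and a push. A minimal sketch of that checkpoint, assuming the remote is named `origin` and the thread is on its own branch. The `checkpoint_wip` name and the `WIP:` message prefix are hypothetical, and Claude may use different commands when you ask it to save its work.

```shell
# Hypothetical helper: commit everything in the working tree and push the current branch.
# $1 = optional short description for the commit message
checkpoint_wip() {
  # Fails on a detached HEAD, where there is no branch to push.
  branch=$(git symbolic-ref --short HEAD) || return 1

  # Stage new, modified, and deleted files that .gitignore doesn't exclude.
  git add -A || return 1

  # "git diff --cached --quiet" exits non-zero when something is staged.
  if ! git diff --cached --quiet; then
    git commit -m "WIP: ${1:-checkpoint}" || return 1
  fi

  # Push even with nothing new staged, so earlier local commits also reach the remote.
  # Assumption: the remote is named "origin".
  git push -u origin "$branch"
}
```

`git add -A` stages every file that isn't ignored, so check `.gitignore` before relying on a checkpoint like this.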

## Troubleshooting

For the GitHub setup prompts in the **New project** dialog, see [Set up GitHub access](#set-up-github-access).

### A thread looks stuck

Claude doesn't post each step a thread takes, so a thread that shows as running with no new messages in the project conversation is usually still working. A new cloud thread also provisions its [cloud environment](/docs/en/cloud-environments) before Claude begins, so its first update takes a moment. Open the thread to see what it's working on. If the thread is waiting on a permission prompt, answer it there.

### Threads guessed or stalled instead of asking

When several threads come back having assumed something wrong, worked around missing access, or stopped with "blocked", the cause is usually the same gap in the project's setup rather than a problem with each task. Sort out which threads are sound before you fix anything:

1. Ask Claude in the conversation: "For every open thread, list what you asked it to do, what it assumed or couldn't reach, and what it's waiting on." Claude reads each thread and answers in the conversation.
2. For each thread that started from a wrong assumption, open it from the **Threads** tab and either mark it resolved from its menu or tell it what to do instead. Its branch and any pull request stay on GitHub until you delete them.
3. Fix the gap once, in [project instructions](#give-a-project-standing-context) or the [environment](#choose-an-environment-for-threads). Then run one thread to confirm the fix before you send the rest of the work again as new threads.
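
Marking a thread resolved leaves its branch on GitHub, so you may want to review and remove that branch from a local checkout. One way to do it with plain Git, assuming the remote is named `origin` and the base branch defaults to `main`. The function names are hypothetical.

```shell
# Hypothetical helper: list the commits a thread's branch has that the base branch lacks.
# $1 = thread branch, $2 = base branch (assumed to be "main" if omitted)
review_thread_branch() {
  git fetch origin || return 1
  git log --oneline "origin/${2:-main}..origin/$1"
}

# Hypothetical helper: delete the branch on the remote once you don't need it.
# $1 = thread branch
delete_thread_branch() {
  # Refuse an empty name so a missing argument fails early.
  [ -n "$1" ] || return 1
  git push origin --delete "$1"
}
```

Keeping review and deletion as separate steps gives you a chance to salvage useful commits first.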

### Claude's replies aren't getting through

If the project conversation shows a "Claude's replies aren't getting through" banner, click **Restart Claude** on it. You can also go to **Project settings > Advanced** and click **Restart** in the **Restart Claude** row. Claude reconnects to the conversation; any reply it was in the middle of writing is lost, and threads aren't affected.

### Repository access errors

These messages mean a thread or the project can't reach one of its repositories:

* **"Couldn't start the session — Claude doesn't have GitHub access to this project's repository"**, reported before the thread starts, when the Claude GitHub App isn't installed on that repository, is suspended, or isn't linked to the GitHub account you connected.
* **"Unable to access your repository"**, reported by a thread when its clone fails: GitHub rejected the clone, the repository wasn't found under the name the project has, or the branch the thread was asked to start from doesn't exist.

To fix GitHub access, click the button the message offers, such as **Install on GitHub** or **Select repositories**. If there's no button, follow [Set up GitHub access](#set-up-github-access). After the fix, ask Claude in the project conversation to start a new thread for the same work.
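
To narrow down an "Unable to access your repository" message, you can check from your own machine whether the repository name and starting branch exist. This sketch uses your local Git credentials rather than the Claude GitHub App, so a pass rules out a wrong name or missing branch but doesn't prove the app has access. The `check_clone_target` name and its messages are hypothetical.

```shell
# Hypothetical helper: check that a repository answers and has a given branch.
# $1 = repository URL, $2 = branch name
check_clone_target() {
  rc=0
  # GIT_TERMINAL_PROMPT=0 makes Git fail instead of prompting for credentials.
  # With --exit-code, ls-remote exits 2 when the remote answers but no ref matches.
  GIT_TERMINAL_PROMPT=0 git ls-remote --exit-code --heads "$1" "refs/heads/$2" \
    >/dev/null 2>&1 || rc=$?

  case "$rc" in
    0) echo "repository and branch found" ;;
    2) echo "branch not found: $2" ;;
    *) echo "repository not reachable: $1" ;;
  esac
  return "$rc"
}
```

If this finds both the repository and the branch, the remaining cause for this message is that GitHub rejected the clone.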

### A thread hit the usage limit

When a thread or the project conversation stops at your plan's five-hour or weekly limit, it waits and by default continues on its own when the limit resets.

To keep a thread or conversation from continuing, turn off **Continue threads automatically when usage limits reset** in [**Project settings > General**](#project-settings-reference) before the reset. The setting applies to the whole project. To continue with the setting off, send the thread or conversation a message after the reset. [Usage limit errors](/docs/en/errors#youve-hit-your-session-limit) explains the limits and when they reset.

### Additional usage credits are required

This message means a thread or the project conversation made a request your plan covers only with usage credits, and usage credits aren't turned on. For example, it asked for a model or context size your plan doesn't include. [Add usage credits to your subscription](/docs/en/costs#add-usage-credits-to-your-subscription) covers who can turn them on or buy them on each plan. Once credits are available, send another message to retry.

### Lost contact with your folder

A thread running on your computer shows this message when the Claude Code session there stops responding, usually because the computer went to sleep or because the desktop app or `claude remote-control` quit. Wake the computer. If the desktop app or `claude remote-control` is no longer running there, start it again:

* **Desktop app**: reopen the app and confirm the [Remote Control dropdown](/docs/en/desktop#choose-what-remote-control-does) is still set to **Continue and start new sessions** or **Only start new sessions**
* **Terminal**: run `claude remote-control` again in the same folder
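
For the terminal case, a small wrapper can restart `claude remote-control` in the right folder and, on macOS, hold off idle sleep while it runs. A minimal sketch: `reconnect_folder` is a hypothetical name, and using macOS `caffeinate` is an assumption about your setup rather than something Remote Control requires.

```shell
# Hypothetical helper: restart Remote Control in the folder the thread was using.
# The parentheses run the body in a subshell, so your current directory doesn't change.
# $1 = path to the folder
reconnect_folder() (
  cd "$1" || exit 1
  if [ "$(uname)" = "Darwin" ]; then
    # Assumption: macOS caffeinate; -i prevents idle sleep while the command runs.
    caffeinate -i claude remote-control
  else
    claude remote-control
  fi
)
```

`caffeinate -i` covers idle sleep only, so closing a laptop lid can still put the computer to sleep.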

### Other messages

These messages name their own cause. The table gives the next step for each.

| Message | What to do |
| :- | :- |
| "Unable to connect to repository" with "Claude couldn't reach GitHub to fetch your repository" | Wait a moment, then ask Claude in the project conversation to start a new thread for the same work |
| "Unable to connect to repository" with "Claude couldn't access your repository or environment" | Your GitHub account needs push access to the repository, and the environment must still exist. Check both in **Project settings > Environment**, then retry |
| "Couldn't show the setup proposal" | The app you have open is older than the **Setup recommendations** Claude sent. Refresh the page or restart the desktop app, or ask Claude to propose the setup again |
| "The project's environment was removed" | Choose a different environment in **Project settings > Environment**; the change applies to new threads |
| "Setup script failed" | [Setup script failed](/docs/en/web-quickstart#setup-script-failed) lists common causes. Fix the script in the environment, then ask Claude in the project conversation to run the task in a new thread, so the script runs again |
| "Claude ran out of context on this turn" | The thread filled its context window. If the message says the thread continues in a fresh session, it carries on by itself; otherwise ask Claude in the project conversation to start a new thread for the remaining work |
| "Claude is out of date on your device" | The computer you picked to run a thread needs Claude Code v2.1.302 or later. Update Claude Code there, or update the desktop app if that's what connects the folder. Then ask Claude to run the task again |
| "Reached the turn limit" | The thread reached the cap on agentic turns that [`CLAUDE_CODE_MAX_TURNS`](/docs/en/env-vars) sets. Send another message to continue, or raise or remove that variable where it's set |
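
For "Claude is out of date on your device", you can compare the installed version against v2.1.302 on the computer you picked. A minimal sketch, assuming `claude --version` prints a version in `major.minor.patch` form. The function names are hypothetical, and the check covers the terminal install, not the copy the desktop app uses.

```shell
# Hypothetical helper: succeed when version $1 is the same as or newer than version $2.
# Compares the three dot-separated parts as numbers, so 2.1.1000 counts as newer than 2.1.302.
version_at_least() {
  awk -v have="$1" -v need="$2" 'BEGIN {
    split(have, h, "."); split(need, n, ".")
    for (i = 1; i <= 3; i++) {
      if (h[i] + 0 > n[i] + 0) exit 0
      if (h[i] + 0 < n[i] + 0) exit 1
    }
    exit 0
  }'
}

# Hypothetical helper: report whether the installed Claude Code is new enough.
check_claude_version() {
  # Assumption: the first x.y.z in the output is the Claude Code version.
  have=$(claude --version | grep -Eo '[0-9]+\.[0-9]+\.[0-9]+' | head -n 1)
  if [ -n "$have" ] && version_at_least "$have" 2.1.302; then
    echo "ok: $have"
  else
    echo "update needed: ${have:-unknown}"
    return 1
  fi
}
```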

## Related resources

* [Use Claude Code in the cloud](/docs/en/claude-code-on-the-web): how the cloud sessions behind each cloud thread work, including GitHub access options and auto-fix on pull requests
* [Configure cloud environments](/docs/en/cloud-environments): change what cloud threads can reach on the network, give them environment variables and network secrets, and install tools with a setup script
* [Automate work with scheduled tasks](/docs/en/routines): schedules, triggers, and management for scheduled tasks, including the ones Claude creates from a project
* [Manage multiple agents with agent view](/docs/en/agent-view): run and track several sessions on your own machine when the work needs tools or services only your machine can reach
* [Projects redesigned: from folder to conversation](https://claude.com/blog/projects-redesigned): the launch announcement, with the thinking behind making a project a conversation with Claude