# Claude Ship
Source: https://code.claude.com/docs/en/claude-ship

Meet the Claude Ship agents for GitHub pull requests: Code Review, PR Steward, and Claude Approvals

Claude Ship is a set of agents that help get your team's GitHub pull requests ready to merge:

* [Code Review](/docs/en/code-review): looks for issues such as logic errors, security vulnerabilities, and broken edge cases
* [PR Steward](/docs/en/pr-steward): works on review feedback and failing checks
* [Claude Approvals](/docs/en/approvals): checks pull requests against an approval policy that you write

Together, they can take a pull request through review, fixes, and an approval decision, so your team doesn't have to manage each step manually. Your settings and GitHub branch rules determine what merges. Claude Ship is available on [Team and Enterprise plans](#who-can-use-claude-ship).

To turn on the agents, go to [Set up Claude Ship](#set-up-claude-ship).

> [!NOTE]
>
> To get a review and fixes locally on one of your own pull requests, run [`/ship`](/docs/en/ship-command) in Claude Code.

## Claude Ship agents

This diagram shows each agent's part in a pull request, and the parts that stay with you and GitHub:

![Diagram of a pull request with all three Claude Ship agents on: Code Review finds problems, PR Steward pushes fixes, and a fix can start another review. Claude Approvals applies your policy, and the merge follows your branch rules.](https://mintcdn.com/claude-code/gL7ZNMqlDOLl_1GR/images/claude-ship-overview.svg?fit=max\&auto=format\&n=gL7ZNMqlDOLl_1GR\&q=85\&s=a124a17e9398c54813ed77f2147a1d41)
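
The flow in the diagram can be sketched as a short simulation. This is a simplified model, not how Claude Ship is implemented: the function, its parameters, and the event names are hypothetical. A fix can start another review, so the list has one entry for each review that runs.

```python
def trace_pull_request(findings_per_review: list[int], branch_rules_pass: bool) -> list[str]:
    """Hypothetical model: list the steps a pull request goes through."""
    events = []
    for findings in findings_per_review:
        events.append("review")  # Code Review looks for problems
        if findings == 0:
            break  # nothing left to fix, so the loop ends
        # A fix can start another review: the next entry in the list, if there is one.
        events.append("fix")  # PR Steward pushes a fix
    events.append("approvals")  # Claude Approvals applies your policy
    if branch_rules_pass:
        events.append("merge")  # the merge depends on your branch rules
    return events


print(trace_pull_request([2, 0], branch_rules_pass=True))
# ['review', 'fix', 'review', 'approvals', 'merge']
```

In this model, only `branch_rules_pass` decides the last step, because the merge follows your branch rules.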

> [!NOTE]
>
> Claude Ship uses AI and may miss bugs, security vulnerabilities, or other issues.

### Code Review finds problems

[Code Review](/docs/en/code-review) reads a change alongside the surrounding code. It posts findings as inline comments on the affected lines, ranked by severity.

### PR Steward pushes fixes

[PR Steward](/docs/en/pr-steward) works on failing checks, merge conflicts, and review comments from human reviewers and from review bots such as Code Review. It pushes commits with its fixes.

PR Steward is designed not to approve or merge pull requests. To enforce the approvals you want before anything merges, require them with branch protection. See [Limits on approvals and merges](/docs/en/pr-steward-security#limits-on-approvals-and-merges).
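
As a minimal sketch, assuming you use classic branch protection rather than rulesets, the following builds a request body for GitHub's `PUT /repos/{owner}/{repo}/branches/{branch}/protection` endpoint. The helper function, the `ci/test` check name, and the chosen values are hypothetical, so adjust them to your repository.

```python
import json


def build_protection_body(approvals: int, required_checks: list[str]) -> dict:
    """Hypothetical helper: build a GitHub branch protection request body."""
    if not 1 <= approvals <= 6:
        raise ValueError("approvals must be between 1 and 6")
    return {
        # strict: the branch must be up to date with the base before merging
        "required_status_checks": {"strict": True, "contexts": required_checks},
        # Apply the rules to repository admins too
        "enforce_admins": True,
        "required_pull_request_reviews": {
            "required_approving_review_count": approvals,
            # Dismiss existing approvals when new commits are pushed
            "dismiss_stale_reviews": True,
        },
        # No restriction on who can push
        "restrictions": None,
    }


# "ci/test" is a hypothetical check name.
body = build_protection_body(approvals=1, required_checks=["ci/test"])
print(json.dumps(body, indent=2))
```

If you save the output as `protection.json`, you could apply it with `gh api -X PUT repos/OWNER/REPO/branches/main/protection --input protection.json`. Compare it with your current settings first, because the request overwrites the fields it sends. Dismissing stale reviews is one way to make sure that a commit pushed after an approval gets another look.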

### Claude Approvals applies your policy

[Claude Approvals](/docs/en/approvals) is a check that reports who still has to approve a pull request. You write its policy file, which can set how many people have to approve changes to a path and where Claude can post an approving review. The check blocks a merge only where you [make it a required check in GitHub](/docs/en/approvals-setup#enforce-your-policy-and-require-claude-approvals), and it normally doesn't block merges in observe mode.
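
The conditions for blocking a merge can be sketched as a small function. The function and its parameters are hypothetical, and the sketch looks only at missing approvals. In observe mode the check normally doesn't block, but it can still wait, fail, or be withheld, for example when the default branch's policy file can't be used. The sketch leaves those cases out.

```python
from itertools import product


def check_blocks_merge(required_in_github: bool, observe_mode: bool, missing_approvals: int) -> bool:
    """Hypothetical model of when the Claude Approvals check blocks a merge."""
    if observe_mode:
        # In observe mode the check normally ends neutral, which GitHub counts as passing.
        return False
    # An enforced policy blocks only if GitHub requires the check.
    return required_in_github and missing_approvals > 0


# Try every combination for a pull request that still needs one approval.
blocking = [
    (required, observe)
    for required, observe in product([True, False], repeat=2)
    if check_blocks_merge(required, observe, missing_approvals=1)
]
print(blocking)  # [(True, False)]
```

Of the four combinations, only a required check with an enforced policy blocks the merge in this model.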

> [!WARNING]
>
> If you use GitHub auto-merge or a merge queue with a policy that doesn't require a person's approval, a change can merge without anyone acting. See [Auto-merge and merge queues](/docs/en/approvals-github-rules#auto-merge-and-merge-queues).

## Set up Claude Ship

Claude Ship's settings are in [**Organization settings > Claude Ship**](https://claude.ai/admin-settings/claude-ship). You need an [Owner role](/docs/en/server-managed-settings#access-control) or the [Claude Ship Admin permission](#delegate-claude-ship-administration).

Turn on one agent at a time in one repository, in this order:

1. [Set up Code Review](/docs/en/code-review-setup)
2. [Set up PR Steward](/docs/en/pr-steward-setup). At first, set the repository to [**Manual (@claude steward)**](/docs/en/pr-steward-setup#choose-when-pr-steward-starts-in-each-repository). PR Steward has no spend limit of its own until you set one.
3. [Set up Claude Approvals](/docs/en/approvals-setup). A policy file in the repository is what starts it, so check [who can turn it on](/docs/en/approvals#who-can-turn-approvals-on-or-off). Start in observe mode, where the **Claude Approvals** check reports what your policy would decide. Observe mode is billed. See [what Approvals costs](/docs/en/approvals-setup#what-approvals-costs).

### If you already use Code Review

Code Review's settings moved to [**Organization settings > Claude Ship**](https://claude.ai/admin-settings/claude-ship).

Once a Claude Approvals policy file, `.claude/approvals.yml`, is on the default branch, automatic reviews normally stop on a pull request unless a matching rule names the `claude/code_review` [classifier](/docs/en/approvals-classifiers). This applies both to enforced policies and to policies in observe mode. To keep automatic reviews, [add the classifier to a rule](/docs/en/approvals-policy#advisory).
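
This behavior can be sketched as follows. Only the `claude/code_review` name comes from Claude Ship. The function, its parameters, and the `example/other` classifier are hypothetical, and the sketch assumes the normal case in a repository where automatic reviews are turned on.

```python
CODE_REVIEW = "claude/code_review"


def gets_automatic_review(policy_on_default_branch: bool, matching_rules: list[list[str]]) -> bool:
    """Hypothetical model. Each item in matching_rules lists the classifiers
    named by one rule that matches the pull request."""
    if not policy_on_default_branch:
        # Assumption: automatic reviews are on for this repository.
        return True
    # The policy mode isn't a parameter: enforced and observe behave the same.
    return any(CODE_REVIEW in classifiers for classifiers in matching_rules)


print(gets_automatic_review(False, []))  # True
# "example/other" is a hypothetical classifier name.
print(gets_automatic_review(True, [["example/other"]]))  # False
print(gets_automatic_review(True, [["example/other"], [CODE_REVIEW]]))  # True
```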

## Delegate Claude Ship administration

On the Enterprise plan, an Owner can let other members manage Claude Ship by giving them the **Claude Ship Admin** permission.

Claude Ship admins can set up and manage Code Review, PR Steward, and Claude Approvals for all repositories and view their analytics. This permission doesn't let them add [usage credits](#plans-and-billing) or change organization spend limits.

To make a member a Claude Ship admin, follow these steps:

**1. Create a role**

In [**Organization settings > Roles**](https://claude.ai/admin-settings/roles), add a role. Under **Admin permissions**, set **Claude Ship Admin** to **Can manage**.

Under **Capabilities**, leave on only the features that the member uses in their own work, then save.

**2. Assign the role**

In [**Groups**](https://claude.ai/admin-settings/groups), add a group, give it that role, and add the member to it.

**3. Change the member's role to Custom**

In [**Members**](https://claude.ai/admin-settings/members), or in your identity provider if it manages roles, set the member's role to **Custom**. The member loses their built-in role, such as User or Admin.

## Plans and billing

Claude Ship is for organizations on Team and Enterprise plans.

### Who can use Claude Ship

Code Review is generally available. PR Steward and Claude Approvals are in public beta. The agents aren't available to organizations that have [Zero Data Retention](/docs/en/zero-data-retention) enabled, have the [HIPAA configuration](/docs/en/hipaa-setup) applied, or use customer-managed encryption keys. Claude Approvals has [more limits](/docs/en/approvals#availability).
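
These requirements can be sketched as a preflight check. The `Organization` type, its fields, and the function are hypothetical, and the sketch leaves out the additional limits on Claude Approvals.

```python
from dataclasses import dataclass


@dataclass
class Organization:
    """Hypothetical record of the settings that affect availability."""
    plan: str
    zero_data_retention: bool = False
    hipaa_configuration: bool = False
    customer_managed_keys: bool = False


def availability_blockers(org: Organization) -> list[str]:
    """Return every reason the agents aren't available. Empty means none found."""
    checks = [
        (org.plan not in {"Team", "Enterprise"}, "plan"),
        (org.zero_data_retention, "Zero Data Retention"),
        (org.hipaa_configuration, "HIPAA configuration"),
        (org.customer_managed_keys, "customer-managed encryption keys"),
    ]
    return [reason for blocked, reason in checks if blocked]


print(availability_blockers(Organization("Team")))  # []
print(availability_blockers(Organization("Enterprise", zero_data_retention=True)))
# ['Zero Data Retention']
```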

### How each Claude Ship agent is billed

Each agent is billed on token usage through your organization's [usage credits](https://support.claude.com/en/articles/12429409-extra-usage-for-paid-claude-plans), separately from your plan's included usage. Approvals bills for [classifier](/docs/en/approvals-classifiers) runs and the Code Reviews that a policy asks for.

> [!NOTE]
>
> Eligible Enterprise organizations can claim promotional Claude Ship credits. For who qualifies, the amount, and the dates, see the [credit terms](https://support.claude.com/en/articles/17603594-free-code-review-promotional-credits-for-claude-enterprise).

If you turn off usage credits in [**Organization settings > Usage**](https://claude.ai/admin-settings/usage), an agent that's on keeps running and billing your organization. To stop its charges, follow [Turn off Claude Ship](#turn-off-claude-ship).

See each agent's costs:

* [Code Review](/docs/en/code-review-costs)
* [PR Steward](/docs/en/pr-steward-setup#set-pr-steward’s-spend-limits)
* [Claude Approvals](/docs/en/approvals-setup#what-approvals-costs)

## Turn off Claude Ship

Turn off Approvals before Code Review, because a policy can start billed reviews even where Code Review is off:

1. [Turn off Approvals](/docs/en/approvals-setup#turn-off-approvals)
2. [Turn off PR Steward](/docs/en/pr-steward-setup#turn-off-pr-steward)
3. [Turn off Code Review](/docs/en/code-review-setup#turn-off-code-review-or-remove-a-repository)
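
The reason for this order can be sketched by walking through the steps and checking for a point where Code Review is off while Approvals is still on. The function and agent identifiers are hypothetical, and the sketch assumes that all three agents start on and that your policy asks for reviews.

```python
def leaves_policy_reviews_running(order: list[str]) -> bool:
    """Hypothetical check: is Code Review ever off while Approvals is on?"""
    # Assumption: all three agents are on at the start.
    enabled = {"approvals", "pr_steward", "code_review"}
    for agent in order:
        enabled.discard(agent)
        if "code_review" not in enabled and "approvals" in enabled:
            # A policy could still start billed reviews at this point.
            return True
    return False


recommended = ["approvals", "pr_steward", "code_review"]
print(leaves_policy_reviews_running(recommended))  # False
print(leaves_policy_reviews_running(recommended[::-1]))  # True
```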

After you turn off the agents, the `/ship` and `/steward` commands stay on. See [how to turn them off](/docs/en/ship-command#turn-off-%2Fship-and-%2Fsteward-for-your-organization).

## Related resources

* [GitHub Actions](/docs/en/github-actions) and [GitLab CI/CD](/docs/en/gitlab-ci-cd): run Claude Code in your own CI
* [Review code locally](/docs/en/code-review-local): get a review in your terminal before you push