# Claude Tag
Source: https://code.claude.com/docs/en/claude-tag

Bring Claude into your team's Slack channels with Claude Tag. Setup and usage documentation is on claude.com.

[Claude Tag](https://claude.com/product/tag) is a Slack integration that runs `@Claude` in your team's channels as your organization's shared identity, with access configured by admins. Anyone in a channel can tag `@Claude` in a thread and assign it a task. To set it up and start using it, read the [Claude Tag documentation](https://claude.com/docs/claude-tag/overview) on claude.com.

Claude Tag is available on Team and Enterprise plans.