# Code Review
Source: https://code.claude.com/docs/en/code-review

Catch bugs in GitHub pull requests with Code Review: Claude reviews each change, verifies its findings, and comments inline. Available on Team and Enterprise plans.

With [Code Review](https://claude.com/product/code-review), Claude reviews the pull requests in your GitHub repositories. Several agents read each change alongside the surrounding code, looking for issues such as logic errors, security vulnerabilities, or broken edge cases. A verification step checks findings against the code before they're reported.

Findings appear as inline comments on the affected lines, ranked by [severity](/docs/en/code-review-pull-requests#severity-levels), with a check run on the pull request. By itself, a review doesn't approve or block the pull request. To set who has to approve based on the review's result, use a [Claude Approvals](/docs/en/approvals) policy file.

![Diagram of a review in four stages. A pull request on GitHub goes to several agents that search in parallel on Anthropic infrastructure. A verification step drops false positives, the remaining findings are deduplicated and ranked by severity, and the review posts inline comments, a summary, and a check run back on GitHub.](https://mintcdn.com/claude-code/gL7ZNMqlDOLl_1GR/images/code-review-pipeline.svg?fit=max\&auto=format\&n=gL7ZNMqlDOLl_1GR\&q=85\&s=536ed72154271e9f16d87ecc91d7d854)

> [!NOTE]
>
> Code Review uses AI to review code and may miss bugs, security vulnerabilities, or other issues. A review with no findings doesn't mean your code is error-free or secure.

To turn on Code Review, an Owner or [Claude Ship admin](/docs/en/claude-ship#delegate-claude-ship-administration) of your Claude organization follows [Set up Code Review](/docs/en/code-review-setup). To get a review another way, run [`/code-review`](/docs/en/code-review-local) in your Claude Code session on any plan, or [compare all the options](#compare-ways-to-get-a-review).

## Availability

Check these requirements before setting up Code Review:

* **Plans**: [Team and Enterprise](/docs/en/feature-availability)
* **Code hosts**: repositories hosted on GitHub, including [GitHub Enterprise Server](/docs/en/github-enterprise-server) and GitHub Enterprise Cloud with data residency. For data residency, have an Owner follow the [GitHub Enterprise Server admin setup](/docs/en/github-enterprise-server#admin-setup) and enter your enterprise's `ghe.com` hostname.
* **Data retention**: Code Review isn't available to organizations with [Zero Data Retention](/docs/en/zero-data-retention) enabled or with the [HIPAA configuration](/docs/en/hipaa-setup) applied, and isn't covered under Anthropic's Business Associate Agreement (BAA).
* **Encryption keys**: Code Review isn't yet available for organizations that use customer-managed encryption keys (CMEK).
* **Cloud providers**: you need a Claude organization on a Team or Enterprise plan even if your developers use Claude Code through Amazon Bedrock, Google Cloud's Agent Platform, or Microsoft Foundry.
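
These requirements all have to hold at once, so they work as a checklist. The following is a minimal sketch of that checklist, not an Anthropic API: the `Organization` type, its field names, the plan and host labels, and the `blockers` function are hypothetical names chosen for illustration.

```python
from dataclasses import dataclass


@dataclass(frozen=True)
class Organization:
    """Hypothetical summary of the settings that affect availability."""

    plan: str
    code_host: str
    zero_data_retention: bool = False
    hipaa_configuration: bool = False
    uses_cmek: bool = False


# Assumed labels for the supported plans and code hosts.
SUPPORTED_PLANS = {"team", "enterprise"}
SUPPORTED_HOSTS = {"github.com", "github-enterprise-server", "ghe.com"}


def blockers(org: Organization) -> list[str]:
    """Return each unmet requirement. An empty list means none were found."""
    problems = []
    if org.plan not in SUPPORTED_PLANS:
        problems.append("plan")
    if org.code_host not in SUPPORTED_HOSTS:
        problems.append("code host")
    # Either setting on its own rules out Code Review.
    if org.zero_data_retention or org.hipaa_configuration:
        problems.append("data retention")
    if org.uses_cmek:
        problems.append("encryption keys")
    return problems
```

The sketch has no cloud provider field because the provider your developers use doesn't change the plan requirement.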

## Set up and use Code Review

Pick the page for what you need to do:

* [Set up Code Review](/docs/en/code-review-setup): check the requirements, install the Claude GitHub App, and choose repositories, a review level, and when reviews run
* [Customize Code Review](/docs/en/code-review-customize): tune what gets flagged with `REVIEW.md` and `CLAUDE.md` files in your repository
* [Read and request reviews on a pull request](/docs/en/code-review-pull-requests): read the findings and their severities, and request another review with a comment
* [Troubleshoot Code Review](/docs/en/code-review-troubleshooting): fix a review that didn't start, failed, or was skipped for budget
* [Code Review costs and usage](/docs/en/code-review-costs): see how reviews are billed, estimate spend, set the monthly spend limit, and track review activity

## How reviews work

By default, Code Review focuses on correctness: bugs that would break production. To change what it flags, [add guidance files](/docs/en/code-review-customize) to your repository.

A review runs on Anthropic infrastructure in four stages:

1. **Find**: several agents examine the diff and the surrounding code in parallel.
2. **Verify**: a verification step checks the candidate findings against the code and filters out false positives.
3. **Rank**: the findings that remain are deduplicated and ranked by severity.
4. **Post**: the review posts its results on the pull request.
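
The four stages can be sketched as a pipeline in which each stage consumes the previous stage's output. This is a simplified illustration of the data flow, not how Code Review is implemented: the `Finding` fields, the numeric severity, the deduplication key, and all function names are assumptions, and a plain substring check stands in for the real verification step.

```python
from concurrent.futures import ThreadPoolExecutor
from dataclasses import dataclass
from typing import Callable


@dataclass(frozen=True)
class Finding:
    """Hypothetical finding: a location, the code it cites, and a severity."""

    path: str
    line: int      # 1-based line number
    evidence: str  # code fragment the finding claims is on that line
    severity: int  # assumed scale: higher is more severe


Files = dict[str, list[str]]  # path -> lines of the file
Agent = Callable[[Files], list[Finding]]


def find(agents: list[Agent], files: Files) -> list[Finding]:
    """Find: run every agent in parallel and pool their candidates."""
    with ThreadPoolExecutor() as pool:
        batches = pool.map(lambda agent: agent(files), agents)
        return [finding for batch in batches for finding in batch]


def verify(candidates: list[Finding], files: Files) -> list[Finding]:
    """Verify: drop candidates whose cited code isn't on the cited line."""

    def holds(finding: Finding) -> bool:
        # Stand-in check, assumed for illustration only.
        lines = files.get(finding.path, [])
        in_range = 1 <= finding.line <= len(lines)
        return in_range and finding.evidence in lines[finding.line - 1]

    return [finding for finding in candidates if holds(finding)]


def rank(findings: list[Finding]) -> list[Finding]:
    """Rank: keep the most severe copy of each duplicate, worst first."""
    best: dict[tuple[str, int, str], Finding] = {}
    for finding in findings:
        key = (finding.path, finding.line, finding.evidence)  # assumed key
        if key not in best or finding.severity > best[key].severity:
            best[key] = finding
    return sorted(best.values(), key=lambda f: f.severity, reverse=True)


def review(
    agents: list[Agent], files: Files, post: Callable[[list[Finding]], None]
) -> None:
    """Post: hand the ranked findings to a caller-supplied publisher."""
    post(rank(verify(find(agents, files), files)))
```

In this ordering, verification runs before ranking, so a false positive never takes a place in the ranked list, however severe it claims to be.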

A review leaves the following on the pull request:

* **Findings**: inline comments on the affected lines, with a summary in the review body
* **A check run**: named **Claude Code Review**, with the findings listed in its [details](/docs/en/code-review-pull-requests#check-run-output)
* **A note in place of findings**: posted when the check run's title reads **Code review found no issues**
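
Because the check run has a fixed name, a script can look it up. The sketch below reads a parsed response from GitHub's REST endpoint for listing check runs, `GET /repos/{owner}/{repo}/commits/{ref}/check-runs`. It assumes the check run's title arrives in GitHub's `output.title` field, and the function names are hypothetical.

```python
from typing import Any, Optional

CHECK_NAME = "Claude Code Review"
NO_ISSUES_TITLE = "Code review found no issues"


def review_title(payload: dict[str, Any]) -> Optional[str]:
    """Return the review check run's title, or None if there isn't one."""
    for run in payload.get("check_runs", []):
        if run.get("name") == CHECK_NAME:
            # Assumption: the title shown on GitHub is in output.title.
            return (run.get("output") or {}).get("title")
    return None


def reported_no_issues(payload: dict[str, Any]) -> bool:
    """True only when the check run exists and has the no-issues title."""
    return review_title(payload) == NO_ISSUES_TITLE
```

A missing check run returns `False`, so a review that never ran isn't mistaken for a review with no findings.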

Code Review chooses the Claude models that reviews run on, and its admin settings don't offer a model choice. To make reviews more or less thorough, change the [review level](#review-levels).

After Code Review is turned on, an Owner can change each repository's setting for [when reviews run](/docs/en/code-review-setup#set-when-reviews-run). Whichever option is set, anyone with write access to the repository can comment `@claude review` on a pull request to [start a review](/docs/en/code-review-pull-requests#comment-commands).

### Review levels

The review level sets how thorough each review is, and a more thorough review costs more:

* **Quick**: a lighter pass. The fastest level, at the lowest cost.
* **Standard**: balanced depth, speed, and cost. The default level.
* **Deep**: the most thorough pass. Takes the longest and costs the most.

An Owner or Claude Ship admin [chooses one level for the organization](/docs/en/code-review-setup#set-the-default-review-level). They can override it for individual repositories, for example with Quick for a routine codebase and Deep for a critical one. For what else drives the cost of each review, see [Code Review costs and usage](/docs/en/code-review-costs).
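
The level a repository gets can be pictured as a lookup with a fallback: the repository's override if it has one, otherwise the organization's level. The sketch below only illustrates that precedence. Levels are set in the admin settings, not in code, and the `Level` enum, the `effective_level` function, and the repository names are hypothetical.

```python
from enum import Enum


class Level(Enum):
    """The three review levels, from lightest to most thorough."""

    QUICK = "quick"
    STANDARD = "standard"
    DEEP = "deep"


def effective_level(
    repo: str,
    overrides: dict[str, Level],
    org_level: Level = Level.STANDARD,  # Standard is the default level
) -> Level:
    """A repository's override wins over the organization's level."""
    return overrides.get(repo, org_level)


# Hypothetical repositories: one routine, one critical.
overrides = {"internal-docs": Level.QUICK, "payments": Level.DEEP}
```

With these overrides, `payments` gets Deep, `internal-docs` gets Quick, and any other repository follows the organization's level.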

### What a review can access

A review reaches your repository through the Claude GitHub App that an Owner or Claude Ship admin [installs during setup](/docs/en/code-review-setup#turn-on-code-review):

* **Where it runs**: on Anthropic infrastructure, in a managed environment. Reviews don't run in [self-hosted environments](/docs/en/self-hosted-environments).
* **What it reads and writes**: inside a review, access to your repository is read-only, and a review doesn't push commits. On the pull request, it posts comments and the [check run](/docs/en/code-review-pull-requests#check-run-output), resolves its own earlier comment threads, and can react to a comment command with 👀. The app itself holds a [broader permission set](/docs/en/github-actions#github-app-permissions) that other Claude features share.
* **How it examines your code**: a review reads the diff and the surrounding code. It doesn't build or run your code.

### Who controls a review

* **Who can start one**: where reviews run automatically, opening or pushing to a pull request can start a review, [except on drafts and forks](/docs/en/code-review-pull-requests#review-drafts-and-pull-requests-from-forks). After some pushes, Code Review [keeps the earlier result](/docs/en/code-review-pull-requests#when-a-push-keeps-the-earlier-result) instead. Only a person with write access to the repository can start one with a [comment command](/docs/en/code-review-pull-requests#comment-commands).
* **Which instructions it follows**: a review reads `REVIEW.md` from the base or default branch, [never from the pull request's own changes](/docs/en/code-review-customize#which-branch-review-md-is-read-from).
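
The rules for who can start a review split into two paths, automatic events and comment commands. The following is a rough sketch of that split, not Code Review's actual logic: the `Event` type, the event labels, and `may_start_review` are hypothetical, it models only the `@claude review` command, and it assumes the exception for drafts and forks applies only to the automatic path.

```python
from dataclasses import dataclass


@dataclass(frozen=True)
class Event:
    """Hypothetical description of activity on a pull request."""

    kind: str  # assumed labels: "open", "push", or "comment"
    is_draft: bool = False
    from_fork: bool = False
    actor_has_write_access: bool = False
    comment: str = ""


def may_start_review(event: Event, automatic_kinds: set[str]) -> bool:
    """Return whether the event is eligible to start a review.

    automatic_kinds stands in for the repository's setting for when
    reviews run. It is empty when reviews don't run automatically.
    """
    if event.kind == "comment":
        # Comment commands depend on write access, whatever the setting.
        # Assumption: draft and fork status don't affect this path.
        is_command = event.comment.strip() == "@claude review"
        return is_command and event.actor_has_write_access
    # Automatic reviews skip drafts and pull requests from forks.
    if event.is_draft or event.from_fork:
        return False
    return event.kind in automatic_kinds
```

The function reports eligibility, not a guarantee: an eligible push can still keep the earlier result, which this sketch doesn't model.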

## Compare ways to get a review

The following table compares the ways to get a review by what starts one, where it runs, and who can use it:

| Option | What starts a review | Where it runs | Who can use it |
| :- | :- | :- | :- |
| [Code Review](#how-reviews-work) | Pull request activity, depending on the repository's setting, or an `@claude review` comment | Anthropic infrastructure | Organizations on a Team or Enterprise plan with GitHub repositories, once an Owner or Claude Ship admin turns it on |
| [`/code-review`](/docs/en/code-review-local) | You run the command on your branch | Your Claude Code session | Anyone, on any plan |
| [Ultrareview](/docs/en/ultrareview) | You start it from Claude Code | A cloud sandbox | Users signed in with a claude.ai account. See [Ultrareview](/docs/en/ultrareview) for availability |
| Claude in your own CI, with [GitHub Actions](/docs/en/github-actions) or [GitLab CI/CD](/docs/en/gitlab-ci-cd) | Your pipeline's events, such as every pull request or merge request | Your own CI runners | Anyone with a Claude API key or cloud provider credentials, on GitHub or GitLab |
| Your own reviewer, as a [subagent](/docs/en/sub-agents) or [skill](/docs/en/skills) | You or Claude invoke it during a session | Wherever you run Claude Code | Anyone who writes one |

## Related resources

* [GitHub Enterprise Server](/docs/en/github-enterprise-server): use Code Review with a self-hosted GitHub instance
* [GitHub App permissions](/docs/en/github-actions#github-app-permissions): the full permission set the Claude GitHub App requests
* [How Anthropic secures its AI-native software development lifecycle](https://claude.com/blog/how-anthropic-secures-its-ai-native-software-development-lifecycle): how automated review fits as one layer of Anthropic's secure development process