# Code Review costs and usage
Source: https://code.claude.com/docs/en/code-review-costs

Estimate and cap what your organization spends on Claude Code Review: how reviews are billed through usage credits, what drives cost, and where to track usage.

[Code Review](/docs/en/code-review) has no flat per-review price. What you spend depends on the cost of each review and on how many reviews run:

* **Cost of each review**: scales with the [review level](/docs/en/code-review-setup#set-the-default-review-level), the size of the change, the complexity of the surrounding code, and how many candidate issues need verification
* **Number of reviews**: set by [how often reviews run](#how-often-reviews-run) in each repository
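
As a rough sketch of how the two factors combine, assume $n_r$ is the number of reviews that run in repository $r$ in a month, $c_{r,i}$ is the cost of review $i$, and $\bar{c}_r$ is that month's average cost per review. These symbols are introduced here for illustration only:

$$
\text{monthly spend} = \sum_{r} \sum_{i=1}^{n_r} c_{r,i} = \sum_{r} n_r \, \bar{c}_r
$$

Under this view, the review level and the size of each change move $\bar{c}_r$, while how often reviews run moves $n_r$.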

## Pricing

Code Review is billed on token usage through [usage credits](https://support.claude.com/en/articles/12429409-extra-usage-for-paid-claude-plans), separately from your plan's included usage. Reviews are billed to your organization, not to the developer who opened the PR or requested the review. Costs appear on your Anthropic bill regardless of whether your organization uses Amazon Bedrock, Google Cloud's Agent Platform, or Microsoft Foundry for other Claude Code features.

### How often reviews run

A repository you add from the admin page starts at **After every push**, which runs the most reviews. Each repository's [**Review runs** setting](/docs/en/code-review-setup#set-when-reviews-run) decides how many reviews a pull request gets:

* **Once after PR creation**: a review runs when the pull request is opened, reopened, or marked ready for review
* **After every push**: a review runs on each push, multiplying cost by the number of pushes
* **Manual (@claude review)**: no review runs on open or push

Comment commands, drafts, and pull requests from forks adjust those counts:

* **`@claude review always` in Once after PR creation or Manual mode**: [opts the PR into push-triggered reviews](/docs/en/code-review-pull-requests#comment-commands), so each push after that comment adds the cost of a review
* **`@claude review always` in After every push mode**: pushes already trigger reviews, so the subscription doesn't change per-push cost
* **`@claude review`**: runs a single review without subscribing to future pushes
* **Drafts and pull requests from forks**: [automatic reviews skip both](/docs/en/code-review-pull-requests#review-drafts-and-pull-requests-from-forks), so pushes to them don't add reviews

In a repository with a [Claude Approvals](/docs/en/approvals-setup#what-approvals-costs) policy file, reviews can start even when the **Review runs** setting wouldn't start them, and [automatic reviews can stop](/docs/en/approvals-policy#advisory).

To pay for fewer reviews where [PR Steward](/docs/en/pr-steward) pushes fixes, you can [skip Code Review on its pushes](/docs/en/pr-steward-setup#skip-code-review-on-pr-steward’s-pushes).
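
To see how the **Review runs** setting, comment commands, drafts, and forks combine into a review count, here is a minimal sketch. It is a model for estimating, not how Code Review is implemented: the function and event names are hypothetical, and it ignores Claude Approvals and PR Steward. In the sketch, **After every push** also reviews a PR when it is opened, reopened, or marked ready for review, each comment command requests one review, and comment commands still run on drafts and forks.

```python
from enum import Enum


class ReviewRuns(Enum):
    ONCE = "Once after PR creation"
    EVERY_PUSH = "After every push"
    MANUAL = "Manual (@claude review)"


# Hypothetical event names, used only in this sketch.
OPEN_EVENTS = {"opened", "reopened", "ready_for_review"}


def count_reviews(mode, events, draft=False, from_fork=False):
    """Hypothetical helper: count the reviews one PR's events would trigger."""
    reviews = 0
    push_triggered = mode is ReviewRuns.EVERY_PUSH
    for event in events:
        if event == "ready_for_review":
            draft = False
        # Automatic reviews skip drafts and pull requests from forks.
        automatic = not (draft or from_fork)
        if event in OPEN_EVENTS:
            # After every push also reviews on these events.
            if automatic and mode is not ReviewRuns.MANUAL:
                reviews += 1
        elif event == "push":
            if automatic and push_triggered:
                reviews += 1
        elif event == "@claude review":
            # Comment commands also run on drafts and forks.
            reviews += 1
        elif event == "@claude review always":
            push_triggered = True
            reviews += 1  # The comment command requests a review.
        else:
            raise ValueError(f"unknown event: {event}")
    return reviews


timeline = ["opened", "push", "push", "@claude review always", "push"]
for mode in ReviewRuns:
    print(mode.value, count_reviews(mode, timeline))
# Once after PR creation 3
# After every push 5
# Manual (@claude review) 2
```

In this sketch, the same timeline produces between two and five reviews depending on the setting.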

## Estimate your spend

Before a wide rollout, run a small pilot to estimate monthly spend from your own pull requests.

1. Set a [monthly spend limit](#limit-your-spend) for the pilot.
2. Turn on Code Review for a few representative repositories with **Review runs** set to **Once after PR creation** or **Manual (@claude review)**.
3. After several reviews have run, go to [claude.ai/analytics/code-review](https://claude.ai/analytics/code-review) and select the week or month when most of the pilot's reviews ran. In the [**Repository breakdown**](#view-usage) table, read each repository's **Avg \$/run** value. This is the estimated average cost, before credits, of the reviews that Claude posted.
4. Multiply that average by the number of pull requests opened in the repository in a month. For **After every push**, multiply again by the typical number of pushes per pull request.

A repository's average changes with the size of its pull requests and with the review level you choose.
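
The multiplication in step 4 can be sketched as follows. The function, repository names, and figures are hypothetical placeholders, not real prices, so substitute the values from your own pilot.

```python
from decimal import Decimal


def monthly_estimate(avg_per_run, prs_per_month, pushes_per_pr=1):
    """Hypothetical helper: estimate one repository's monthly spend.

    Leave pushes_per_pr at 1 unless the repository uses After every push.
    """
    return avg_per_run * prs_per_month * pushes_per_pr


# Placeholder inputs: (average per run, PRs per month, pushes per PR).
pilot = {
    "repo-a": (Decimal("4.00"), 50, 1),  # Once after PR creation
    "repo-b": (Decimal("6.50"), 20, 3),  # After every push
}

estimates = {name: monthly_estimate(*inputs) for name, inputs in pilot.items()}
total = sum(estimates.values())
print(estimates["repo-a"], estimates["repo-b"], total)  # 200.00 390.00 590.00
```

Because the average is an estimate before credits, treat the total as a planning figure rather than a forecast of your invoice.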

## Limit your spend

Until a limit is set, Code Review has no monthly spend limit of its own, even during a trial of your plan. To set one, go to [claude.ai/admin-settings/usage](https://claude.ai/admin-settings/usage) and configure the limit for the Claude Code Review service. The limit applies to the whole organization.

Code Review skips reviews when any of these runs out:

* **Code Review spend limit**: the monthly limit you set for the Claude Code Review service. Reviews resume when it resets at the start of the next billing period, or sooner if you raise it.
* **Organization spend limit**: your organization's overall monthly spend limit for usage credits. Raise it on the same page.
* **Usage credits balance**: your organization's balance of usage credits. Add credits on the same page.

Code Review also skips reviews once the remaining amount is less than the expected cost of one review. Whenever a review is skipped for one of these reasons, developers see a [comment on the PR](/docs/en/code-review-troubleshooting#review-didn’t-run-and-the-pr-shows-a-budget-message).
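
These skip rules can be modeled with a short sketch that finds which budget blocks the next review. The function and amounts are hypothetical.

```python
from decimal import Decimal


def blocking_budget(remaining, expected_cost):
    """Hypothetical helper: name the first budget that blocks a review, or None."""
    for name, amount in remaining.items():
        if amount is None:
            continue  # No limit is set, so this budget can't block a review.
        # Skipped when a budget runs out or what's left is less than one expected review.
        if amount <= 0 or amount < expected_cost:
            return name
    return None


# Placeholder amounts left in each budget.
remaining = {
    "Code Review spend limit": Decimal("3.00"),
    "Organization spend limit": None,
    "Usage credits balance": Decimal("500.00"),
}

print(blocking_budget(remaining, Decimal("5.00")))  # Code Review spend limit
print(blocking_budget(remaining, Decimal("2.00")))  # None
```

In the first call, the review is skipped even though the Code Review limit isn't fully spent and plenty of credits remain.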

To monitor spend, use the [analytics dashboard](#view-usage).

### Set a monthly spend limit for a repository

An Owner can set a monthly spend limit for a repository. Code Review and [PR Steward](/docs/en/pr-steward) have separate limits, and you can set either or both. Your organization's other limits still apply. Amounts are in US dollars at list price, before discounts, and spend resets on the first of each month (UTC).
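
Because the reset follows UTC, the first of the month can begin while it is still the last day of the month in your local time zone. This sketch computes the first of the next UTC month for a given moment. The function is hypothetical.

```python
from datetime import date, datetime, timedelta, timezone


def next_reset(now):
    """Hypothetical helper: return the first of the next UTC month after an aware datetime."""
    utc = now.astimezone(timezone.utc)
    if utc.month == 12:
        year, month = utc.year + 1, 1
    else:
        year, month = utc.year, utc.month + 1
    # Spend resets on the first of each month (UTC).
    return date(year, month, 1)


# 18:00 on January 31 at UTC-8 is already February 1 in UTC.
local = datetime(2025, 1, 31, 18, 0, tzinfo=timezone(timedelta(hours=-8)))
print(next_reset(local).isoformat())  # 2025-03-01
```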

Set a repository's limit in its **Edit** dialog:

1. In [**Organization settings > Claude Ship**](https://claude.ai/admin-settings/claude-ship#code-review), click **Edit** beside the repository.
2. In the **Monthly spend limit** row, click **Add limit** or **Change**.
3. Enter an amount in the **Code review** or **Steward** field.
4. Click **Save**.

To set one default limit for all your repositories, use the **Monthly spend limit per repository** row under the **Repositories** table. Each repository gets the full amount. If you also set a limit on a specific repository, that limit overrides the default.

To remove a repository's limit, clear its field and click **Save**. The default limit then applies, if you set one.
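
The precedence between a repository's own limit and the default can be sketched like this for a single limit, such as the Code Review one. The function, repository names, and amounts are hypothetical.

```python
from decimal import Decimal


def effective_limit(repo, repo_limits, default=None):
    """Hypothetical helper: the repository's own limit wins, then the default."""
    own = repo_limits.get(repo)
    return own if own is not None else default  # None means no repository limit.


# Placeholder amounts in US dollars at list price.
default_limit = Decimal("100")
repo_limits = {"repo-a": Decimal("250")}
repos = ["repo-a", "repo-b", "repo-c"]

# Each repository gets the full default, so the limits add up instead of being shared.
combined = sum(effective_limit(r, repo_limits, default_limit) for r in repos)
print(combined)  # 450

# Clearing a repository's limit falls back to the default.
del repo_limits["repo-a"]
print(effective_limit("repo-a", repo_limits, default_limit))  # 100
```

Since the default isn't a shared pool, the combined amount grows with each repository you add. Use the organization-wide limits to cap the total.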

Code Review and PR Steward handle their limits differently:

* **Code Review**: [skips paid reviews](/docs/en/code-review-troubleshooting#review-didn’t-run-and-the-pr-shows-a-budget-message) once the remaining amount is too small to cover one review
* **PR Steward**: [pauses or stops, and can spend past the limit first](/docs/en/pr-steward-setup#set-pr-steward’s-spend-limits)

## View usage

Go to [claude.ai/analytics/code-review](https://claude.ai/analytics/code-review) to see Code Review activity across your organization.

| Section | What it shows |
| :- | :- |
| PRs reviewed by Code Review | Daily count of pull requests reviewed over the selected time range |
| Code Review cost | Code Review spend so far this month |
| Code Review feedback | Count of review comments that were auto-resolved because a developer addressed the issue |
| Code Review findings | Daily count of [findings by severity level](/docs/en/code-review-pull-requests#severity-levels), from reviews Claude posted over the selected time range |
| Repository breakdown | Per-repository counts of PRs reviewed, comments resolved, and review runs, with estimated cost and a per-PR view |

The **Code Review cost** card shows an amount only when the current month is selected.

Cost figures in analytics can differ from your invoice. **Repository breakdown** costs are estimated at list price, before any discounts or credits, and cover only reviews that Claude posted on a pull request. For invoice-accurate spend, refer to your Anthropic bill.

## Related resources

* [Set up Code Review](/docs/en/code-review-setup): where to choose the review level and when reviews run in each repository
* [Read and request reviews on a pull request](/docs/en/code-review-pull-requests): the comment commands, pull requests from forks, and the budget message developers see when a review is skipped
* [Code Review](/docs/en/code-review): what a review checks and what it posts
* [Manage costs effectively](/docs/en/costs): spend controls and usage tracking for the rest of Claude Code