# Customize Code Review
Source: https://code.claude.com/docs/en/code-review-customize

Tune what Code Review flags on your pull requests with REVIEW.md and CLAUDE.md: recalibrate severity, skip paths, add checks, and see which copy applies.

You can change what [Code Review](/docs/en/code-review) flags on your repository by committing instructions to it. This is how you cut nit volume, stop comments on generated files, or add a rule your team cares about. Put the instructions in one of these files:

* **`CLAUDE.md`**: [project instructions](/docs/en/memory) that Claude Code reads for every task, reviews included. Code Review also reads [`AGENTS.md` files](#use-claude-md-for-project-wide-rules).
* **`REVIEW.md`**: instructions for reviews alone. Use it to say what your team wants flagged, at what severity, and what to skip.

To set up review-only instructions, add `REVIEW.md` at your repository root and merge it. Then [protect your default branch](#which-branch-review-md-is-read-from).

> [!NOTE]
>
> To change how thorough reviews are or when they run, ask an Owner to change the [review level](/docs/en/code-review-setup#set-the-default-review-level) or the [**Review runs** setting](/docs/en/code-review-setup#set-when-reviews-run).

## Use CLAUDE.md or AGENTS.md for project-wide rules

Put project-wide rules in your repository's `CLAUDE.md` or [`AGENTS.md`](/docs/en/memory#agents-md) files. When a change clearly breaks one of their rules, Code Review can flag it at whichever [severity level](/docs/en/code-review-pull-requests#severity-levels) fits the issue.

A review reads the `CLAUDE.md` at your repository root and the `CLAUDE.md` files in the parent directories of each changed file. You can put an `AGENTS.md` in the same directories, with or without a `CLAUDE.md` there.
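
To check which instruction files sit on the path of a given change, you can walk from the repository root down to the changed file. This is a minimal sketch of that lookup, not Code Review's implementation. The `instruction_files` helper and the sample paths are hypothetical, and the root-first order of the result is an assumption.

```python
from pathlib import PurePosixPath

NAMES = ("CLAUDE.md", "AGENTS.md")


def instruction_files(changed_path: str, repo_files: set[str]) -> list[str]:
    """Hypothetical helper: list instruction files at the root and in parent directories."""
    found = []
    # .parents runs from the nearest directory up to ".", so reverse it.
    # Assumption: root-first order is only for readability.
    for directory in reversed(PurePosixPath(changed_path).parents):
        for name in NAMES:
            candidate = str(directory / name)
            if candidate in repo_files:
                found.append(candidate)
    return found


# Hypothetical repository contents
repo = {"CLAUDE.md", "services/AGENTS.md", "services/billing/CLAUDE.md", "src/CLAUDE.md"}
print(instruction_files("services/billing/invoice.py", repo))
# ['CLAUDE.md', 'services/AGENTS.md', 'services/billing/CLAUDE.md']
```

`src/CLAUDE.md` is missing from the result because `src/` isn't a parent directory of the changed file.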

## Use REVIEW.md for review-only rules

`REVIEW.md` is a file at your repository root that tailors Code Review to your project. On a [protected branch](#what-a-review-reads-for-each-branch-setup), you can also place a `REVIEW.md` in [most subdirectories](#when-a-subdirectory-review-md-doesnt-apply) to add checks for changes under that subdirectory, on top of the root file.

The agents that find issues and the agents that verify them receive the contents of `REVIEW.md` as your repository's review instructions, alongside Code Review's default review guidance. The step that writes the final review also consults the file before it settles severity and writes the summary.

This example layout has a root file and one subdirectory file:

```text theme={null}
your-repo/
├── REVIEW.md            # Root file
├── services/
│   └── billing/
│       └── REVIEW.md    # Adds checks for changes under services/billing/
└── src/
```

Before you rely on a subdirectory file, protect your default branch and check [what a review reads for your branch setup](#what-a-review-reads-for-each-branch-setup).

> [!NOTE]
>
> The local [`/code-review` command](/docs/en/code-review-local) also follows your root `REVIEW.md`, in Claude Code v2.1.333 or later. For subdirectory files, see [What the review reads and edits](/docs/en/code-review-local#what-the-review-reads-and-edits).

### When a subdirectory REVIEW.md doesn't apply

If a `REVIEW.md` is in or below a subdirectory named in this list, Code Review skips it. Each name matches a whole subdirectory name at any depth, ignoring case, so `Tests` matches and `integration-tests` doesn't:

* **Tests**: `test`, `tests`, `__tests__`, `testdata`, `fixtures`, `__fixtures__`, `golden`, `corpus`, `snapshots`, `__snapshots__`
* **Examples**: `example`, `examples`, `sample`, `samples`, `demo`, `demos`
* **Generated code**: `generated`
* **Third-party code**: `vendor`, `third_party`, `third-party`, `thirdparty`, `node_modules`, `bower_components`, `external`, `extern`, `deps`, `godeps`, `pods`, `carthage`, `site-packages`, `contrib`

Put checks for those subdirectories in the root `REVIEW.md`, or in a parent subdirectory's `REVIEW.md` that Code Review reads.
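
The matching rule above can be sketched as a check on each directory name in the file's path. The names come from the list. The `is_skipped` helper and the sample paths are hypothetical, and this is one reading of the rule rather than Code Review's own code.

```python
from pathlib import PurePosixPath

SKIPPED = {
    # Tests
    "test", "tests", "__tests__", "testdata", "fixtures", "__fixtures__",
    "golden", "corpus", "snapshots", "__snapshots__",
    # Examples
    "example", "examples", "sample", "samples", "demo", "demos",
    # Generated code
    "generated",
    # Third-party code
    "vendor", "third_party", "third-party", "thirdparty", "node_modules",
    "bower_components", "external", "extern", "deps", "godeps", "pods",
    "carthage", "site-packages", "contrib",
}


def is_skipped(review_path: str) -> bool:
    """Hypothetical helper: True if any directory in the path is on the list."""
    directories = PurePosixPath(review_path).parts[:-1]  # drop the file name
    # Compare whole names, ignoring case, at any depth
    return any(part.lower() in SKIPPED for part in directories)


print(is_skipped("app/Tests/REVIEW.md"))          # True
print(is_skipped("vendor/lib/REVIEW.md"))         # True
print(is_skipped("integration-tests/REVIEW.md"))  # False
```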

Keep the subdirectory `REVIEW.md` files that apply to a pull request's changed paths within 150,000 bytes in total, not counting the root file. If the [check run](/docs/en/code-review-pull-requests#check-run-output) reports that some of them didn't fit, shorten the files.
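
You can estimate that total before you open a pull request. This sketch assumes that each subdirectory file counts once no matter how many changed paths sit under it, and that `sizes` already leaves out files in skipped subdirectories. The `subdirectory_total` helper, the paths, and the sizes are hypothetical.

```python
from pathlib import PurePosixPath

LIMIT = 150_000  # bytes, not counting the root file
ROOT = PurePosixPath(".")


def subdirectory_total(changed: list[str], sizes: dict[str, int]) -> int:
    """Hypothetical helper: sum the subdirectory REVIEW.md files above changed paths."""
    # Assumption: a set, so each file counts once per pull request
    applicable = {
        str(directory / "REVIEW.md")
        for path in changed
        for directory in PurePosixPath(path).parents
        if directory != ROOT  # the root file is excluded from this limit
    }
    return sum(sizes.get(path, 0) for path in applicable)


# Hypothetical file sizes in bytes
sizes = {
    "REVIEW.md": 40_000,
    "services/REVIEW.md": 90_000,
    "services/billing/REVIEW.md": 70_000,
}
total = subdirectory_total(["services/billing/invoice.py", "services/billing/tax.py"], sizes)
print(total, total <= LIMIT)  # 160000 False
```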

### Example REVIEW.md

This `REVIEW.md` recalibrates severity for a backend service, caps nits, skips generated files, and adds repo-specific checks.

```markdown theme={null}
# Review instructions

## What Important means here

Reserve Important for findings that would break behavior, leak data,
or block a rollback: incorrect logic, unscoped database queries, PII
in logs or error messages, and migrations that aren't backward
compatible. Style, naming, and refactoring suggestions are Nit at
most.

## Cap the nits

Report at most five Nits per review.

## Do not report

- Anything CI already enforces: lint, formatting, type errors
- Generated files under `src/gen/` and any `*.lock` file
- Test-only code that intentionally violates production rules

## Always check

- New API routes have an integration test
- Log lines don't include email addresses, user IDs, or request bodies
- Database queries are scoped to the caller's tenant
```

### Choose what to write in REVIEW.md

Write `REVIEW.md` in freeform Markdown to change what a review finds and reports. It doesn't change the format of the review. Find the problem you're seeing, then add an instruction like the one shown. The [example](#example-review-md) uses the first four.

* **The wrong things are marked Important**: redefine what 🔴 Important means for your repository. The default calibration targets production code, and a docs repository, a config repository, or a prototype might want a much narrower definition. State which classes of finding are Important and which are Nit at most. You can also escalate, for example treating any `CLAUDE.md` violation as Important.
* **Too many nits**: cap how many 🟡 Nit comments a single review posts. A cap like "report at most five nits" keeps reviews actionable.
* **Comments on generated files or on what CI already checks**: list the paths and classes of finding that Claude should skip. Common candidates are generated code, lockfiles, and vendored dependencies, along with anything your CI already enforces, like linting or spellcheck. For paths that warrant some review but not full scrutiny, set a higher bar instead: "in `scripts/`, only report if near-certain and severe."
* **A team rule isn't being checked**: add rules you want flagged on every pull request, like "new API routes must have an integration test."
* **Findings that turn out to be wrong**: require evidence before a class of finding is posted. For example, write "behavior claims need a `file:line` citation in the source, not an inference from naming."

Some of these instructions [need the root file on a protected default branch](#which-branch-review-md-is-read-from).

Keep `REVIEW.md` to instructions that change review behavior, and leave general project context in `CLAUDE.md`.

### Include other files in REVIEW.md

You can split review instructions across several files and pull them into your root `REVIEW.md`. Use this when `REVIEW.md` grows long or when you already keep review rules in another file.

To include a file, add a line to the root `REVIEW.md` with only `@` and the file name on it. Code Review puts the file's contents in place of that line, so they apply as part of `REVIEW.md`. In this example, the root file gives one instruction of its own and then includes two rule files:

```markdown theme={null}
# Review instructions

Report at most five Nits per review.

@review-security.md
@review-api.md
```

Save the included files at the repository root, beside `REVIEW.md`:

```text theme={null}
your-repo/
├── REVIEW.md
├── review-security.md
└── review-api.md
```

Code Review includes the files when it reads `REVIEW.md` from a protected branch, so check [which branch a review reads for your repository](#what-a-review-reads-for-each-branch-setup):

* **Protected branch**: Code Review puts the included file in place of its `@` line
* **Unprotected default branch**: the `@` line stays in `REVIEW.md` as plain text. If the pull request changes the file the line names, the line is left out.
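
The two cases can be modeled as a single pass over the lines of the root file. This is a rough sketch that ignores the size limits and skill files. The `expand` helper and its parameters are hypothetical.

```python
import re

# A line with only "@" and a file name, with no spaces or slashes
INCLUDE = re.compile(r"@([^\s/]+)")


def expand(review: str, root_files: dict[str, str], protected: bool,
           changed: frozenset[str] = frozenset()) -> str:
    """Hypothetical helper: show the root REVIEW.md text after @ lines are handled."""
    out = []
    for line in review.splitlines():
        match = INCLUDE.fullmatch(line)
        name = match.group(1) if match else None
        if protected and name in root_files:
            out.append(root_files[name])  # contents replace the @ line
        elif not protected and name in changed:
            continue  # the pull request changes this file, so drop the line
        else:
            out.append(line)  # everything else stays as plain text
    return "\n".join(out)


review = "Report at most five Nits.\n@review-api.md"
files = {"review-api.md": "New routes need a test."}
print(expand(review, files, protected=True))
# Report at most five Nits.
# New routes need a test.
```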

When a review doesn't apply an included file, check each of these:

* **Location**: move the file to the repository root. Except for a [skill file](#include-a-skill-file), a path into a subdirectory such as `@docs/review-rules.md` isn't included.
* **Name**: match the file name exactly, including case, and use a name without spaces. A line whose name matches no file beside `REVIEW.md` stays in `REVIEW.md` as plain text, and the check run doesn't report it as a skipped include.
* **One level**: list every file in the root `REVIEW.md`. An `@` line in an included file or in a subdirectory `REVIEW.md` stays as plain text ([skill files differ](#include-a-skill-file)), and a Markdown link to another file isn't an include.
* **Limits**: include at most eight different files, and keep `REVIEW.md` and the files it includes under 150,000 bytes combined. A file that would reach the byte limit is skipped whole, not cut short. The check run reports how many include lines it skipped for either limit.
* **Links**: keep Markdown links at 64 or fewer across `REVIEW.md` and the files it includes. Links to `http`, `https`, or `mailto` addresses and to `#` anchors don't count, and neither do links in a [skill file](#include-a-skill-file). Past that limit, the review skips your whole root `REVIEW.md`, not only the included files. The check run then [says the instructions weren't applied](/docs/en/code-review-troubleshooting#the-check-run-mentions-review-md).
* **Merged copy**: merge the included file into the [branch `REVIEW.md` is read from](#which-branch-review-md-is-read-from). The review reads both from the same commit, never from the pull request's own changes.
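
Most of this checklist can be tested before you merge. The sketch below is a hypothetical linter, `check_includes`, that covers location, name, nesting, limits, and links. It assumes UTF-8 files, counts only inline `[text](target)` links, and leaves skill files out of every count, so treat a clean result as a hint rather than a guarantee.

```python
import re

MAX_FILES, MAX_BYTES, MAX_LINKS = 8, 150_000, 64
INCLUDE = re.compile(r"^@(\S+)$", re.MULTILINE)
LINK = re.compile(r"\[[^\]]*\]\(([^)\s]+)")  # assumption: inline links only
EXEMPT = ("http://", "https://", "mailto:", "#")


def check_includes(review: str, root_files: dict[str, str]) -> list[str]:
    """Hypothetical helper: report include problems in a root REVIEW.md."""
    problems, included = [], []
    for name in dict.fromkeys(INCLUDE.findall(review)):  # distinct names, in order
        if name.startswith(".claude/skills/"):
            continue  # skill files are out of scope for this sketch
        if "/" in name:
            problems.append(f"{name}: not at the repository root")
        elif name not in root_files:
            problems.append(f"{name}: no file with this exact name")
        else:
            included.append(name)
            if INCLUDE.search(root_files[name]):
                problems.append(f"{name}: nested @ line stays as plain text")
    if len(included) > MAX_FILES:
        problems.append("more than eight included files")
    texts = [review] + [root_files[name] for name in included]
    # Assumption: sizes are measured as UTF-8 bytes
    if sum(len(text.encode("utf-8")) for text in texts) >= MAX_BYTES:
        problems.append("150,000 bytes or more combined")
    links = [t for text in texts for t in LINK.findall(text) if not t.startswith(EXEMPT)]
    if len(links) > MAX_LINKS:
        problems.append("more than 64 counted links")
    return problems


review = "@review-api.md\n@docs/review-rules.md\n@Review-API.md"
for problem in check_includes(review, {"review-api.md": "See [guide](docs/api.md)."}):
    print(problem)
# docs/review-rules.md: not at the repository root
# Review-API.md: no file with this exact name
```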

### Include a skill file

To have reviews follow guidance you keep in a [skill](/docs/en/skills), include the skill's `SKILL.md` in your root `REVIEW.md`.

Add `@` and the path to `SKILL.md`, in the form `.claude/skills/<folder>/SKILL.md`, on a line of its own:

```markdown theme={null}
# Review instructions

Report at most five Nits per review.

@.claude/skills/api-review/SKILL.md

Treat any change under `migrations/` as Important.
```

Protect the [branch that `REVIEW.md` is read from](#which-branch-review-md-is-read-from), because Code Review includes a skill file only when it reads `REVIEW.md` from a protected branch. The skill file counts toward the limits of eight files and 150,000 bytes, and has its own limit of 30,000 bytes.

#### Write a skill line that Code Review includes

For Code Review to include the skill from an `@` line, follow these rules:

* **Path**: write the path as `.claude/skills/<folder>/SKILL.md` from the repository root, with the skill's folder directly under `skills/`. Unlike a file name at the root, a path of this form that matches no file is skipped, and the check run counts it as a skipped include.
* **Source**: to use guidance from any other file under `.claude/`, or from a [bundled, personal, or plugin skill](/docs/en/skills#where-skills-live), copy it into a file beside `REVIEW.md`
* **File**: commit `SKILL.md` as a regular text file. If the file or a folder in its path is a symbolic link, replace the link with a copy.
* **Size**: keep `SKILL.md` at 30,000 bytes or less, frontmatter included
* **Count**: write at most eight skill lines. If you repeat a line, it counts again toward the eight.
* **Folder name**: use a name without spaces. A line with a space in its path stays in `REVIEW.md` as plain text, and the check run doesn't report it as a skipped include.
* **Blocks in `REVIEW.md`**: keep the `@` line out of code fences. Close every HTML comment and every `<pre>`, `<script>`, `<style>`, or `<textarea>` block above it.

When Code Review skips a skill line for breaking the File, Size, Count, or Blocks rule, the check run's [message about skipped include lines](/docs/en/code-review-troubleshooting#the-check-run-mentions-review-md) counts it. The message appears only when the review applies `REVIEW.md` from a protected branch.
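
A small script can catch several of these mistakes early. This sketch, with a hypothetical `check_skill_lines` helper and made-up sizes, covers the path, folder name, size, count, and code fence rules. It doesn't check symbolic links or open HTML blocks. Its fence tracking is simplified.

```python
import re

MAX_LINES, MAX_SKILL_BYTES = 8, 30_000
# One folder, with no spaces, directly under skills/
SKILL = re.compile(r"@(\.claude/skills/[^/\s]+/SKILL\.md)")
FENCES = ("`" * 3, "~" * 3)


def check_skill_lines(review: str, sizes: dict[str, int]) -> list[str]:
    """Hypothetical helper: report skill lines that are unlikely to be included."""
    problems, count, in_fence = [], 0, False
    for line in review.splitlines():
        if line.lstrip().startswith(FENCES):
            in_fence = not in_fence  # simplified: any fence marker toggles the state
            continue
        if not line.startswith("@.claude/"):
            continue
        match = SKILL.fullmatch(line)
        if match is None:
            problems.append(f"{line}: wrong path form")
            continue
        count += 1  # repeats count again
        path = match.group(1)
        if in_fence:
            problems.append(f"{line}: inside a code fence")
        elif count > MAX_LINES:
            problems.append(f"{line}: more than eight skill lines")
        elif path not in sizes:
            problems.append(f"{line}: no such file")
        elif sizes[path] > MAX_SKILL_BYTES:
            problems.append(f"{line}: over 30,000 bytes")
    return problems


review = "@.claude/skills/api-review/SKILL.md\n@.claude/skills/team/db/SKILL.md"
sizes = {".claude/skills/api-review/SKILL.md": 31_000}  # hypothetical size
for problem in check_skill_lines(review, sizes):
    print(problem)
# @.claude/skills/api-review/SKILL.md: over 30,000 bytes
# @.claude/skills/team/db/SKILL.md: wrong path form
```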

#### Check what a review gets from a skill

A review gets only the body of `SKILL.md` from an included skill, so check your skill against this list:

* **Frontmatter**: repeat in the body anything a review needs from the [frontmatter](/docs/en/skills#frontmatter-reference), for example the conditions that `description` gives for using the skill
* **Injected commands**: write out what a [`!` command](/docs/en/skills#inject-dynamic-context) would supply. Code Review doesn't run the command, and replaces the whole line or block that holds it with a placeholder.
* **Substitutions**: replace `$ARGUMENTS` and other [substitutions](/docs/en/skills#available-string-substitutions) with fixed text, because a review leaves them as written
* **Supporting files**: copy what a review needs from scripts, linked files, or `@file` references into `SKILL.md`
* **Exclusions and Nit caps**: write instructions that exclude findings or cap Nits in `REVIEW.md` or a file beside it, not in the skill. Code Review doesn't accept a skill's text as the reason for either.
* **Links to repository files**: state in words what a link or `@file` reference points to. The review sees the path as plain text or as a placeholder.

If you edit the skill's `!` commands, `$ARGUMENTS`, or links, you also change how it works in Claude Code. If your team relies on those, copy the guidance into a file beside `REVIEW.md` and include that file in place of the skill.
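
To find the lines that need attention, you can scan the body of the skill. This is a rough sketch: the `skill_body` and `audit` helpers are hypothetical, and the regular expressions are assumptions that catch only the inline `!` command form, `$ARGUMENTS`, and common reference shapes.

```python
import re

# Assumption: approximate patterns, not the ones Code Review uses
PATTERNS = {
    "injected command": re.compile(r"!`[^`]+`"),
    "substitution": re.compile(r"\$ARGUMENTS\b"),
    "@file reference": re.compile(r"(?<!\S)@[\w./-]+\.\w+"),
    "repository link": re.compile(r"\]\((?!https?:|mailto:|#)[^)]+\)"),
}


def skill_body(text: str) -> list[str]:
    """Hypothetical helper: drop frontmatter delimited by --- lines."""
    lines = text.splitlines()
    if lines and lines[0] == "---" and "---" in lines[1:]:
        return lines[lines.index("---", 1) + 1:]
    return lines


def audit(text: str) -> list[tuple[str, str]]:
    """Hypothetical helper: pair each suspect body line with the reason."""
    return [
        (kind, line)
        for line in skill_body(text)
        for kind, pattern in PATTERNS.items()
        if pattern.search(line)
    ]


skill = (
    "---\ndescription: Review API changes\n---\n"
    "Diff: !`git diff`\nFocus on $ARGUMENTS.\nSee [rules](rules.md)."
)
print([kind for kind, _ in audit(skill)])
# ['injected command', 'substitution', 'repository link']
```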

#### Characters that Code Review changes in skill text

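Code Review changes some characters in the skill's text, so your code samples reach a review in altered form. In these examples, backticks, square brackets, and `|` become other characters, and a space is added after `<` and `@`: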

```text theme={null}
In SKILL.md:       Use `items[0]`, never `List<String>`.
The review reads:  Use ˋitems(0)ˋ, never ˋList< String>ˋ.

In SKILL.md:       Run `ps | grep api` and ask @alice.
The review reads:  Run ˋps ¦ grep apiˋ and ask @ alice.
```

If a rule depends on one of those characters, also state the rule in words.

### Which branch REVIEW.md is read from

Code Review reads `REVIEW.md` from the pull request's base branch or from the default branch, never from the pull request's own changes. To change review behavior, merge the `REVIEW.md` change first.

Keep `REVIEW.md` on your default branch and protect that branch. When a review reads the copy on a protected default branch, it honors these instructions from the root file:

* Lowering a finding's severity
* Excluding paths, files, or classes of issue
* Capping nit comments

Write exclusions and Nit caps in `REVIEW.md` or a file beside it, not in an [included skill](#include-a-skill-file).

#### What counts as branch protection

Code Review counts these settings as protection:

* **Default branch**: a classic branch protection rule or a ruleset
* **Any other branch**: a ruleset only

For a ruleset to count, turn on one of these rules:

* **Restrict updates**
* **Require a pull request before merging**, with at least one required approval. On branches other than the default, also dismiss approvals on a new push or require approval of the last push.
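
Taken together, these conditions form a short decision rule. The sketch below uses a hypothetical `Ruleset` class whose field names don't match any API, and it assumes each ruleset must meet the conditions on its own.

```python
from dataclasses import dataclass


@dataclass
class Ruleset:
    """Hypothetical summary of the ruleset settings that matter here."""
    restrict_updates: bool = False
    require_pull_request: bool = False
    required_approvals: int = 0
    dismiss_approvals_on_push: bool = False
    require_last_push_approval: bool = False


def ruleset_counts(rules: Ruleset, is_default: bool) -> bool:
    if rules.restrict_updates:
        return True
    if not (rules.require_pull_request and rules.required_approvals >= 1):
        return False
    # Branches other than the default need one of the two push settings
    return is_default or rules.dismiss_approvals_on_push or rules.require_last_push_approval


def is_protected(is_default: bool, has_classic_rule: bool, rulesets: list[Ruleset]) -> bool:
    if is_default and has_classic_rule:
        return True  # a classic rule counts only on the default branch
    # Assumption: each ruleset is judged on its own
    return any(ruleset_counts(rules, is_default) for rules in rulesets)


one_approval = Ruleset(require_pull_request=True, required_approvals=1)
print(is_protected(True, False, [one_approval]))   # True
print(is_protected(False, False, [one_approval]))  # False
```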

#### What a review reads for each branch setup

The following table shows which copy of `REVIEW.md` and which files a review reads for each branch protection setup.

| Branch protection | Copy read | Files read |
| :- | :- | :- |
| The default branch is protected, and the pull request targets it or targets a branch no ruleset protects | Default branch | Root file, the files it includes, and [most subdirectory files](#when-a-subdirectory-review-md-doesnt-apply) |
| The pull request targets another branch that a ruleset protects | That base branch | Root file, the files it includes, and [most subdirectory files](#when-a-subdirectory-review-md-doesnt-apply) |
| The default branch isn't protected, and the base branch has no protection rule of either kind | Default branch | Root file |
| Code Review can't confirm the protection settings. This includes an unprotected default branch with a base branch that has only a classic rule | None | None |
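
The table can also be read as an ordered set of checks. This is a sketch with a hypothetical `what_is_read` helper and parameter names. It assumes `base_ruleset` means a ruleset that counts as protection, and it doesn't model a base branch whose ruleset falls short of that.

```python
from typing import Optional

ALL_FILES = "root file, includes, most subdirectory files"
ROOT_ONLY = "root file"


def what_is_read(default_protected: bool, base_is_default: bool,
                 base_ruleset: bool = False, base_classic: bool = False,
                 confirmed: bool = True) -> tuple[Optional[str], Optional[str]]:
    """Hypothetical helper: return (copy read, files read)."""
    if not confirmed:
        return None, None  # protection settings can't be confirmed
    # Assumption: base_ruleset is True only for a ruleset that counts
    if not base_is_default and base_ruleset:
        return "base branch", ALL_FILES
    if default_protected:
        return "default branch", ALL_FILES
    if not base_is_default and base_classic:
        return None, None  # unprotected default, base has only a classic rule
    return "default branch", ROOT_ONLY


print(what_is_read(default_protected=False, base_is_default=True))
# ('default branch', 'root file')
print(what_is_read(default_protected=False, base_is_default=False, base_classic=True))
# (None, None)
```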

If the check run mentions `REVIEW.md`, see [The check run mentions REVIEW.md](/docs/en/code-review-troubleshooting#the-check-run-mentions-review-md).

## Related resources

* [Code Review](/docs/en/code-review): what the service is and how a review runs
* [Read and request reviews on a pull request](/docs/en/code-review-pull-requests#severity-levels): what each severity level means and how findings appear
* [Set up Code Review](/docs/en/code-review-setup): the review level and when reviews run, which an Owner sets
* [Review locally with `/code-review`](/docs/en/code-review-local): the `/code-review` command, its arguments, and effort levels
* [Measure reviews with `/eval-builder`](/docs/en/eval-builder): score the local `/code-review` command on your past bugs, and compare scores after a root `REVIEW.md` change
* [Memory](/docs/en/memory): how `CLAUDE.md` files work across Claude Code