# Review locally with /code-review
Source: https://code.claude.com/docs/en/code-review-local

Run `/code-review` in a Claude Code session to find bugs in your branch's changes, point the review at a pull request or path, and have Claude apply the fixes.

`/code-review` is a command you type at the Claude Code prompt, in the session where you're working. Claude reviews the changes on your branch, looks for correctness bugs, and reports what it found in your conversation.

The command works on any plan. The review runs in your own session, so it counts toward your plan's usage or API billing the same way the rest of the session does.

> [!NOTE]
>
> To have every pull request in a repository reviewed automatically on GitHub, see [Code Review](/docs/en/code-review), a managed service that an Owner or [Claude Ship admin](/docs/en/claude-ship#delegate-claude-ship-administration) turns on.

`/review` is an alias of `/code-review`.

**1. Run /code-review**

Run the command:

```text
/code-review
```

With no target, the review covers the changes on your current branch. To point the review at a pull request, another branch, a path, or a range of commits instead, see [Choose what to review](#choose-what-to-review).

You can also add flags:

* `--fix`: asks Claude to apply the findings to your working tree after the review. Its edits go through your [permission mode](/docs/en/permission-modes).
* `--comment`: posts the findings on a GitHub pull request as inline comments, or on a [GitLab merge request](#post-findings-to-a-gitlab-merge-request) as a single note.

**2. Keep working**

In a terminal session, the review runs as a background [subagent](/docs/en/sub-agents) with its own context window, so it doesn't fill your conversation. The findings arrive in your conversation when the review completes.

**3. Act on the findings**

Ask Claude to fix what the review found. With `--fix` or `--comment`, Claude applies or posts the findings as part of the review, and you may be asked to approve its edits.

## Choose what to review

To review something other than your current branch, type a target at the end of the command, after the [effort level](#tune-effort-and-arguments) and any flags. Claude receives that text as the review target. A target can be a pull request number, a branch name, a file or directory path, or a Git revision range.

The following table shows what to type for common targets:

| To point the review at | Type |
| :- | :- |
| Your current branch and uncommitted changes | `/code-review` |
| Your last 15 commits | `/code-review HEAD~15..HEAD` |
| One branch against another | `/code-review main...my-feature` |
| A single commit, where `abc1234` is the commit's hash | `/code-review abc1234^..abc1234` |
| A pull request by number | `/code-review 1234` |
| A file or directory path | `/code-review src/auth` |
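The order of the parts (effort level, then flags, then target) can be sketched as a small string builder, which may help if you generate review prompts from a script. The helper names `build_review_command`, `last_commits`, and `single_commit` are hypothetical and not part of Claude Code. The range formats come from the table.

```python
from typing import Optional, Sequence


def build_review_command(
    effort: Optional[str] = None,
    flags: Sequence[str] = (),
    target: Optional[str] = None,
) -> str:
    """Hypothetical helper: join the parts as effort, flags, target."""
    parts = ["/code-review"]
    if effort:
        parts.append(effort)
    parts.extend(flags)
    if target:
        parts.append(target)  # The target always comes last.
    return " ".join(parts)


def last_commits(count: int) -> str:
    """Hypothetical helper: the range covering the last `count` commits."""
    return f"HEAD~{count}..HEAD"


def single_commit(sha: str) -> str:
    """Hypothetical helper: the range from a commit's first parent to the commit."""
    return f"{sha}^..{sha}"


print(build_review_command("high", ["--fix"], last_commits(15)))
# /code-review high --fix HEAD~15..HEAD
print(build_review_command(target=single_commit("abc1234")))
# /code-review abc1234^..abc1234
```

In Git, `abc1234^` names the commit's first parent, so the single-commit form doesn't resolve for a repository's root commit.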

With no target, `/code-review` reviews your branch's commits ahead of your `origin` remote's default branch, plus your uncommitted changes to tracked files. These cases change which commits it reviews:

* **Branch stacked with Graphite or git-town**: Claude Code v2.1.347 or later compares against the parent branch when it detects the stack.
* **No detected stack, on Claude Opus 5 at `medium` or `high` [effort](#tune-effort-and-arguments)**: the review compares against your branch's upstream, so it skips commits you already pushed there.
* **Fork with a remote named `upstream`, on any other model or effort level**: Claude Code v2.1.359 or later can compare against that remote to skip commits already there.

To review the whole branch, pass a target such as `main...my-feature`.
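The cases for a review with no target can be read as an ordered decision. This is a minimal model of that reading, not Claude Code's implementation. The function name and parameters are hypothetical. It leaves out the fork case, so it models a checkout with no remote named `upstream`.

```python
from typing import Tuple


def comparison_base(
    version: Tuple[int, int, int],
    model: str,
    effort: str,
    stack_detected: bool,
) -> str:
    """Hypothetical model of what a no-target review compares against."""
    # A detected Graphite or git-town stack comes before the Claude Opus 5 case.
    if stack_detected and version >= (2, 1, 347):
        return "parent branch"
    if model == "claude-opus-5" and effort in {"medium", "high"}:
        return "branch upstream"
    return "origin default branch"


print(comparison_base((2, 1, 360), "claude-opus-5", "high", False))
# branch upstream
print(comparison_base((2, 1, 360), "claude-opus-5", "max", False))
# origin default branch
```

Under this model, changing only the effort level can change which commits a review covers, which is why an explicit range is the more predictable choice.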

With `ultra`, Claude Code reads the target differently. See [Text after the effort level and flags](#text-after-the-effort-level-and-flags).

## What the review reads and edits

Check these before you run a review, especially with `--fix`:

* **Edits**: without `--fix`, the review's instructions ask Claude for a report only. With `--fix`, they also ask it to apply the findings to your working tree. Either way, any edit goes through your permission mode.
* **Rewinding**: a background review applies its `--fix` edits outside your session's [checkpoints](/docs/en/checkpointing#subagent-edits-not-restored). After a background review, `/rewind` restores only the files Claude had already edited in your conversation. The review's edits to other files stay, so use Git to revert them. When the review [runs in the foreground](#run-in-the-foreground), it edits your working tree during your own turn, so `/rewind` restores its edits as usual.
* **`CLAUDE.md`**: the review follows your `CLAUDE.md`, including in a non-interactive `-p` run.
* **Root `REVIEW.md`**: the review follows the root [`REVIEW.md`](/docs/en/code-review-customize#use-review-md-for-review-only-rules) from your `origin` remote's default branch, as of your last fetch. Requires Claude Code v2.1.333 or later.
* **Subdirectory `REVIEW.md` files**: when you pass a commit range or omit the [target](#choose-what-to-review), the review also follows the default branch's `REVIEW.md` files in [most subdirectories](/docs/en/code-review-customize#when-a-subdirectory-review-md-doesnt-apply) with committed changes. Requires Claude Code v2.1.334 or later.
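The rewinding rule amounts to a set difference. This sketch shows which files `/rewind` would leave changed after a `--fix` review. The function name and file paths are hypothetical, and it assumes you already know which files each side edited.

```python
from typing import Set


def files_left_after_rewind(
    conversation_edited: Set[str],
    review_edited: Set[str],
    background: bool,
) -> Set[str]:
    """Hypothetical model: files whose review edits /rewind doesn't restore."""
    if not background:
        # A foreground review edits during your turn, so /rewind covers it.
        return set()
    # /rewind restores only files Claude had already edited in the conversation.
    return review_edited - conversation_edited


# Illustrative paths only.
leftover = files_left_after_rewind(
    conversation_edited={"src/auth/login.py"},
    review_edited={"src/auth/login.py", "src/auth/token.py"},
    background=True,
)
print(sorted(leftover))
# ['src/auth/token.py']
```

Run `git diff` on a leftover file before you revert it. `git restore <path>` discards every unstaged change in that file, including your own.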

## How findings are reported

Claude reports the findings as text in its reply in these two cases:

* In a terminal session, where `/code-review` runs the review as a [forked subagent](/docs/en/skills#run-skills-in-a-subagent)
* In a `-p` run with text or JSON output

In a host application that requests the findings list, such as the [desktop app](/docs/en/desktop#review-your-code), Claude reports the findings through the [`ReportFindings` tool](/docs/en/tools-reference) instead, at every effort level. When Claude fixes reported findings later in the session, it reports them again, and Claude Code marks each finding in the updated list as fixed, skipped, or no change needed.

A finding can have one of these severities, from most to least severe:

| Severity | Meaning |
| :- | :- |
| Important | A bug that should be fixed before merging, because the reviewed change adds it or makes it worse |
| Pre-existing | A bug already in the codebase that the change leaves as it was |
| Nit | A minor issue worth fixing: code that breaks a `CLAUDE.md` rule, or a bug that harms nobody, such as a misleading log message |
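One way to read the table is as a sort. In this sketch, `Severity` is a hypothetical name.

```python
from enum import IntEnum


class Severity(IntEnum):
    """Hypothetical ranking: a lower value is more severe."""
    IMPORTANT = 0
    PRE_EXISTING = 1
    NIT = 2


found = [Severity.NIT, Severity.IMPORTANT, Severity.PRE_EXISTING]
print([severity.name for severity in sorted(found)])
# ['IMPORTANT', 'PRE_EXISTING', 'NIT']
```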

### Show nits and pre-existing bugs

On [Fable models](/docs/en/model-config#work-with-fable) and Claude Opus 5.5 or later, `/code-review` hides nits and pre-existing bugs by default at any [effort](#tune-effort-and-arguments) below `max`. To include those findings, run `/code-review --include-nits --include-pre-existing`.

This default applies in the terminal. From Claude Code v2.1.347, it also applies with [`claude -p`](/docs/en/headless) and the [Agent SDK](/docs/en/agent-sdk/overview). From v2.1.348, it also applies in the [VS Code extension](/docs/en/vs-code), the [desktop app](/docs/en/desktop), and [cloud sessions](/docs/en/claude-code-on-the-web).

A nit or pre-existing bug still appears if Claude marks it as a security problem or a [`REVIEW.md`](/docs/en/code-review-customize#use-review-md-for-review-only-rules) violation. In a `claude -p` run with text or JSON output, Claude marks these findings in the reply text with a `category` of `security` or `review-md`.
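These visibility rules can be sketched as a single filter. The `is_shown` function, its parameters, and the lowercase severity strings are hypothetical. The `security` and `review-md` categories come from the text, and `model_hides` stands in for the model and version checks.

```python
from typing import Optional

ALWAYS_SHOWN = {"security", "review-md"}


def is_shown(
    severity: str,
    effort: str,
    model_hides: bool,
    category: Optional[str] = None,
    include_nits: bool = False,
    include_pre_existing: bool = False,
) -> bool:
    """Hypothetical model of whether a finding appears in the report."""
    # Nothing is hidden at max effort or where the default doesn't apply.
    if not model_hides or effort == "max":
        return True
    # Security problems and REVIEW.md violations bypass the filter.
    if category in ALWAYS_SHOWN:
        return True
    if severity == "nit":
        return include_nits
    if severity == "pre-existing":
        return include_pre_existing
    return True  # Important findings are never hidden by this default.


print(is_shown("nit", "high", model_hides=True))  # False
print(is_shown("nit", "high", model_hides=True, category="security"))  # True
```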

## Tune effort and arguments

Beyond `--fix` and `--comment`, the command takes these flags:

* `--post`: on an `ultra` cloud review of a `github.com` pull request, preselects posting the finished findings to the PR in the launch dialog. See [Post findings to the pull request](/docs/en/ultrareview#post-findings-to-the-pull-request). Requires Claude Code v2.1.227 or later.
* `--max-findings <n>`, `--max-findings all`, or `--max-findings default`: reports up to `n` findings in place of the review's usual limit, lifts the limit with `all`, or restores the usual limit with `default`. A review that reports through the `ReportFindings` tool reports at most 32 findings. Later reviews reuse the value you typed until you pass `--max-findings default`, but a value passed in a non-interactive `-p` run isn't remembered. Requires Claude Code v2.1.288 or later.
* `--include-nits` and `--include-pre-existing`: show the [nits and pre-existing bugs](#show-nits-and-pre-existing-bugs) that a review hides by default. Pass one or both. Requires Claude Code v2.1.339 or later.
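The `--max-findings` behavior combines a remembered value with a cap. This sketch models the two together. The `MaxFindings` class is hypothetical, and the usual limit of 10 is a placeholder, since this page doesn't state the real number.

```python
from typing import Optional

REPORT_FINDINGS_CAP = 32  # Cap when reporting through the ReportFindings tool.


class MaxFindings:
    """Hypothetical model of how --max-findings is resolved and remembered."""

    def __init__(self, usual_limit: int) -> None:
        self.usual_limit = usual_limit
        self.remembered = "default"

    def resolve(
        self,
        typed: Optional[str] = None,
        interactive: bool = True,
        via_tool: bool = False,
    ) -> Optional[int]:
        """Return the limit for one run, where None means no limit."""
        value = typed if typed is not None else self.remembered
        if typed is not None and interactive:
            self.remembered = typed  # Values from -p runs aren't stored.
        if value == "default":
            limit = self.usual_limit
        elif value == "all":
            limit = None
        else:
            limit = int(value)
        if via_tool:
            return REPORT_FINDINGS_CAP if limit is None else min(limit, REPORT_FINDINGS_CAP)
        return limit


setting = MaxFindings(usual_limit=10)  # 10 is an illustrative placeholder.
print(setting.resolve("50"))  # 50
print(setting.resolve(via_tool=True))  # 32
print(setting.resolve("default"))  # 10
```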

Pass an [effort level](/docs/en/model-config#adjust-effort-level) to trade coverage for confidence. At `low`, the review reports the findings it's most confident in, so you see fewer false positives. From `medium` through `max`, the review broadens coverage.

When you don't type a level, the review reuses the last level from `low` through `max` you typed, even in an earlier session. Claude Code shows a notice such as `Reusing high effort, the level you typed last time`. These rules decide which level a run uses:

* **Typing a level**: a level you type, like `/code-review high`, changes what later runs reuse
* **Non-interactive runs**: a level you pass in a non-interactive `-p` run doesn't update the remembered level
* **`ultra`**: the review neither uses nor updates the remembered level
* **No level ever typed**: the review uses the session's current effort
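The four rules can be sketched as one small state holder. The `EffortMemory` class is hypothetical and keeps the level in memory, whereas Claude Code remembers it across sessions.

```python
from typing import Optional


class EffortMemory:
    """Hypothetical model of which effort level a review run uses."""

    def __init__(self) -> None:
        self.remembered: Optional[str] = None

    def resolve(
        self,
        session_effort: str,
        typed: Optional[str] = None,
        interactive: bool = True,
    ) -> str:
        if typed == "ultra":
            return typed  # ultra neither uses nor updates the remembered level.
        if typed is not None:
            if interactive:
                self.remembered = typed  # A -p run skips this update.
            return typed
        # No level typed: reuse the last one, else the session's current effort.
        return self.remembered or session_effort


memory = EffortMemory()
print(memory.resolve("medium"))  # medium
print(memory.resolve("medium", typed="high"))  # high
print(memory.resolve("medium", typed="low", interactive=False))  # low
print(memory.resolve("medium"))  # high
```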

### Post findings to a GitLab merge request

When you pass `--comment` for a GitLab merge request, Claude Code posts the findings through GitLab's `glab` CLI. If `glab` isn't installed, Claude prints the findings in the terminal instead. Requires Claude Code v2.1.257 or later.

Pass the merge request as its URL or a `!123` reference. Claude Code treats a bare number or branch name as a merge request only when the checkout's origin is on `gitlab.com`. On a self-managed GitLab instance, pass the URL or `!123` form.
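A rough model of that rule follows. The function name and host names are hypothetical, and recognizing a URL by its `/merge_requests/<number>` path is an assumption about how such a check could work.

```python
import re
from urllib.parse import urlparse


def is_merge_request(target: str, origin_host: str) -> bool:
    """Hypothetical check: would this target be read as a GitLab merge request?"""
    if re.fullmatch(r"!\d+", target):
        return True  # The !123 form works on any GitLab instance.
    url = urlparse(target)
    if url.scheme in {"http", "https"}:
        # Assumption: merge request URLs contain /merge_requests/<number>.
        return re.search(r"/merge_requests/\d+", url.path) is not None
    # Anything else is treated as a bare number or branch name.
    return origin_host == "gitlab.com"


print(is_merge_request("123", "gitlab.com"))  # True
print(is_merge_request("123", "git.example.com"))  # False
print(is_merge_request("!123", "git.example.com"))  # True
```

If you pass the `!123` form from an interactive Bash prompt, wrap the prompt in single quotes. Inside double quotes, Bash treats `!123` as history expansion.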

### Text after the effort level and flags

After the effort level and flags, Claude Code reads the rest of the line as the review target. The `ultra` argument changes that reading:

* **With `ultra`**: Claude Code reads a single word as a base branch or PR number. Longer text that doesn't name a branch or PR becomes [a note attached to the review](/docs/en/ultrareview#pass-a-request-in-plain-words). `/code-review ultra check my auth changes` reviews your current branch, and Claude relates the findings to your note.
* **Without `ultra`**: everything left is the review target, even when it starts with another command name. `/code-review /fix-issue 123` reviews with `/fix-issue 123` as target text instead of loading `/fix-issue` as a second [stacked skill](/docs/en/skills#stack-several-skills-in-one-message).
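The two readings can be compared in a short sketch. The function name and the returned labels are hypothetical. The `names_branch_or_pr` parameter stands in for however Claude Code decides that longer text names a branch or PR, which this page doesn't describe.

```python
from typing import Tuple


def read_trailing_text(
    text: str,
    ultra: bool,
    names_branch_or_pr: bool = False,
) -> Tuple[str, str]:
    """Hypothetical model: label the text left after the effort level and flags."""
    text = text.strip()
    if not text:
        return ("none", text)
    if not ultra:
        # Everything left is the target, even another command name.
        return ("target", text)
    if len(text.split()) == 1:
        # A single word is a base branch or PR number.
        return ("base branch or pr", text)
    if names_branch_or_pr:
        return ("branch or pr", text)
    return ("note", text)


print(read_trailing_text("check my auth changes", ultra=True))
# ('note', 'check my auth changes')
print(read_trailing_text("/fix-issue 123", ultra=False))
# ('target', '/fix-issue 123')
```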

## Run in the foreground

To make the review run in the foreground, do one of these:

* Run it in non-interactive mode, with the `-p` flag or the Agent SDK. Claude Code waits for a local review and includes the findings in the response. For a cloud review, see [Run ultrareview non-interactively](/docs/en/ultrareview#run-ultrareview-non-interactively).
* Set [`CLAUDE_CODE_DISABLE_BACKGROUND_TASKS`](/docs/en/env-vars) to `1`, which also turns off other background task features.
* Run `/code-review` again while an earlier review is still in progress.
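The first two options can be scripted. This minimal sketch assumes the `claude` executable is on your `PATH` and you're already authenticated. The three helper names are hypothetical.

```python
import os
import subprocess
from typing import Dict, List, Optional


def headless_review_argv(target: Optional[str] = None) -> List[str]:
    """Hypothetical helper: arguments for a non-interactive local review."""
    prompt = "/code-review" if target is None else f"/code-review {target}"
    return ["claude", "-p", prompt]  # Assumption: claude is on PATH.


def run_and_capture(argv: List[str]) -> str:
    """Hypothetical helper: wait for the command and return its stdout."""
    done = subprocess.run(argv, capture_output=True, text=True, check=True)
    return done.stdout


def foreground_env() -> Dict[str, str]:
    """Hypothetical helper: a copy of the environment with background tasks off."""
    return {**os.environ, "CLAUDE_CODE_DISABLE_BACKGROUND_TASKS": "1"}


print(headless_review_argv("main...my-feature"))
# ['claude', '-p', '/code-review main...my-feature']
```

Call `run_and_capture(headless_review_argv())` from your repository to collect the findings as text. To start an interactive session with background tasks off, pass `env=foreground_env()` to `subprocess.run(["claude"])`.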

## Let Claude start the review

Claude can start `/code-review` on its own, without you typing the command:

* **When you ask in plain language**: ask Claude to review your changes and it can run the skill
* **From a scheduled task**: a [session-scoped scheduled task](/docs/en/scheduled-tasks) with `/code-review` as its prompt runs the review

A session-scoped scheduled task never launches the [cloud review](#escalate-to-ultrareview), so schedule `/code-review` without the `ultra` argument.

To stop both Claude and scheduled tasks from starting the review while keeping `/code-review` available for you to type, add a [`skillOverrides`](/docs/en/skills#override-skill-visibility-from-settings) entry to a [settings file](/docs/en/settings#where-settings-live) such as `~/.claude/settings.json`:

```json
{
  "skillOverrides": {
    "code-review": "user-invocable-only"
  }
}
```
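If the settings file already has other keys, merge the entry in rather than overwriting the file. This sketch assumes the file holds a plain JSON object. The function name and `exampleKey` are hypothetical, and the demo writes to a temporary directory so your real settings stay untouched.

```python
import json
import tempfile
from pathlib import Path


def make_review_user_only(path: Path) -> dict:
    """Hypothetical helper: add the override and keep every other setting."""
    # Assumption: an existing file contains a plain JSON object.
    settings = json.loads(path.read_text(encoding="utf-8")) if path.exists() else {}
    settings.setdefault("skillOverrides", {})["code-review"] = "user-invocable-only"
    path.parent.mkdir(parents=True, exist_ok=True)
    path.write_text(json.dumps(settings, indent=2) + "\n", encoding="utf-8")
    return settings


with tempfile.TemporaryDirectory() as tmp:
    demo = Path(tmp) / "settings.json"
    demo.write_text('{"exampleKey": true}', encoding="utf-8")  # Illustrative key.
    result = make_review_user_only(demo)

print(result)
# {'exampleKey': True, 'skillOverrides': {'code-review': 'user-invocable-only'}}
```

To change your user settings, pass `Path.home() / ".claude" / "settings.json"` instead.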

## Escalate to ultrareview

`/code-review ultra --fix` runs the deeper [ultrareview](/docs/en/ultrareview) in the cloud, then asks Claude to apply its findings to your working tree when they arrive back in your session.

Ultrareview uses its own scope:

* **What it compares**: your current branch against the repository's default branch, plus uncommitted and staged changes in the working tree
* **Sensitive files**: for uncommitted changes to files named like credentials or keys, such as `.env` and `*.tfvars` files, Claude Code follows the rules for [uploading a local repository to a cloud session](/docs/en/claude-code-on-the-web#send-local-repositories-without-github)
* **A different base**: pass a branch name, such as `/code-review ultra develop`, to compare against that branch instead of the default branch

When the target is a `github.com` pull request, you can have Claude [post the finished findings to the PR](/docs/en/ultrareview#post-findings-to-the-pull-request) as a comment from your GitHub account. Requires Claude Code v2.1.227 or later.

> [!NOTE]
>
> Ultrareview requires authentication with a claude.ai account, among [other requirements](/docs/en/ultrareview#requirements). You can't run it if your organization has enabled Zero Data Retention, has the [HIPAA configuration](/docs/en/hipaa-setup) applied to Claude Code and Cowork, or uses [customer-managed encryption keys](https://platform.claude.com/docs/en/manage-claude/cmek) (CMEK). To review your changes locally, run `/code-review`.
>
> Ultrareview isn't available on Amazon Bedrock, Google Cloud's Agent Platform, or Microsoft Foundry. If you run `/code-review ultra` on those providers, Claude Code runs a local review in your session instead.
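The conditions in the note lead to three outcomes, sketched here. The function name, parameters, and provider labels are hypothetical. The sketch covers only the conditions listed on this page.

```python
# Illustrative labels for the providers named in the note.
LOCAL_FALLBACK_PROVIDERS = {"bedrock", "agent-platform", "foundry"}


def ultra_outcome(
    provider: str,
    claude_ai_account: bool,
    zero_data_retention: bool = False,
    hipaa: bool = False,
    cmek: bool = False,
) -> str:
    """Hypothetical model of what /code-review ultra does, given these inputs."""
    # On these providers, Claude Code runs a local review in your session instead.
    if provider in LOCAL_FALLBACK_PROVIDERS:
        return "local review"
    if not claude_ai_account or zero_data_retention or hipaa or cmek:
        return "unavailable"
    # Other ultrareview requirements aren't modeled here.
    return "cloud review"


print(ultra_outcome("bedrock", claude_ai_account=False))  # local review
print(ultra_outcome("anthropic", claude_ai_account=True, cmek=True))  # unavailable
```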

To run a cloud review from a script or CI job, use the [`claude ultrareview` subcommand](/docs/en/ultrareview#run-ultrareview-non-interactively), which waits for the findings and prints them to stdout.
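Because the subcommand prints to stdout, a CI step can save the findings to a file. This sketch assumes `claude` is on the job's `PATH` and authenticated. The function name is hypothetical, and it passes the exit code through without interpreting it, since this page doesn't define what each code means.

```python
import subprocess
from pathlib import Path
from typing import Sequence


def save_cloud_review(
    output: Path,
    command: Sequence[str] = ("claude", "ultrareview"),  # Assumption: on PATH.
) -> int:
    """Hypothetical helper: write the command's stdout to a file."""
    # stderr is left attached so any messages still reach the CI log.
    done = subprocess.run(list(command), stdout=subprocess.PIPE, text=True)
    output.write_text(done.stdout, encoding="utf-8")
    return done.returncode
```

For example, `raise SystemExit(save_cloud_review(Path("findings.txt")))` writes the findings to a file of your choosing and ends the step with the subcommand's exit code.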

## Measure reviews with `/eval-builder`

To find out which of your repository's past bugs `/code-review` catches, or to test a `REVIEW.md` change before you merge it, run [`/eval-builder`](/docs/en/eval-builder).

## Change or build on the review

`/code-review` is a [bundled skill](/docs/en/skills#bundled-skills): its instructions are built into Claude Code, so there is no `SKILL.md` file on disk to open or edit. To give reviews project rules to follow, add them to a [`REVIEW.md` file](#what-the-review-reads-and-edits). To go further, start from one of these pages:

* **Replace the command**: write a project or personal skill named `code-review`. See [Resolve skills that share a name](/docs/en/skills#resolve-skills-that-share-a-name).
* **Build your own reviewer**: write a reviewer [subagent](/docs/en/sub-agents) or a review [skill](/docs/en/skills).
* **Use a related command**: [`/simplify`](/docs/en/commands#all-commands) reviews for cleanup only and applies its fixes, and [`/verify`](/docs/en/skills#run-and-verify-your-app) runs your app to confirm a change works.

## Related resources

* [Code Review](/docs/en/code-review): the managed service that reviews every pull request on GitHub for your organization
* [Ultrareview](/docs/en/ultrareview): setup, limits, and cost of the deeper cloud review
* [Commands](/docs/en/commands): the one-line reference for `/code-review`, `/review`, `/simplify`, and `/verify`
* [Skills](/docs/en/skills): how bundled skills work and how to write your own