# Read and request reviews on a pull request
Source: https://code.claude.com/docs/en/code-review-pull-requests

Read Code Review findings on your GitHub pull request, respond to or dismiss them, and request a review with `@claude review`.

Code Review is a managed service that your Claude organization turns on for a set of GitHub repositories. Once it's on, Claude reviews pull requests in those repositories. It posts its findings as inline comments, a summary in the review body, and a check run named **Claude Code Review**. An Owner or [Claude Ship admin](/docs/en/claude-ship#delegate-claude-ship-administration) controls [when reviews run](/docs/en/code-review-setup#set-when-reviews-run) and [how thorough they are](/docs/en/code-review-setup#set-the-default-review-level) for each repository.

By itself, a review doesn't approve or block your pull request. If a repository has a [Claude Approvals](/docs/en/approvals#keep-automatic-code-reviews) policy file, the policy can use a review's result to decide who has to approve. The policy can also change which pull requests get an automatic review.

> [!NOTE]
>
> If your plan doesn't include Code Review, you can still have Claude review your branch from a Claude Code session: see [Review locally with `/code-review`](/docs/en/code-review-local).

## Severity levels

Claude marks each finding with one of three severity levels:

| Marker | Severity | Meaning |
| :- | :- | :- |
| 🔴 | Important | A bug that should be fixed before merging |
| 🟡 | Nit | A minor issue worth fixing |
| 🟣 | Pre-existing | A bug that was in the codebase before this PR |

When the review recorded its reasoning, a finding has a collapsed **Why this was flagged** section. Expand it to read why Claude flagged the issue and how it verified the problem.

To change what Claude flags in your repository or how it ranks severity, see [Customize Code Review](/docs/en/code-review-customize).

## Respond to findings

To clear a finding, resolve its thread or push a fix.

* **Dismiss it**: resolve the thread yourself on GitHub. If your pull request has a **Claude Approvals** check, that check [may not count your resolve](/docs/en/approvals-troubleshooting#approvals-doesn’t-pass-after-you-resolve-a-review-thread).
* **Fix the issue**: change the code and push. The next review of the pull request resolves its earlier thread when it judges the issue fixed.
  * **With [PR Steward](/docs/en/pr-steward#what-pr-steward-fixes) on the pull request**: it can push its own fix for an Important finding, so pull the branch before you start.
* **Explain or disagree**: reply to the comment. The thread stays open after you reply. The next review of the pull request reads the replies on its earlier findings, and can resolve the thread or post one follow-up reply. If the same kind of finding keeps coming back, ask a maintainer to add a rule to [`REVIEW.md`](/docs/en/code-review-customize#choose-what-to-write-in-review-md).

To request a new review, comment `@claude review` as a [top-level pull request comment](#comment-commands).

You can merge with findings still open, unless your repository's own rules block the merge. If its branch protection [requires conversation resolution](https://docs.github.com/en/repositories/configuring-branches-and-merges-in-your-repository/managing-protected-branches/about-protected-branches#require-conversation-resolution-before-merging), resolve each finding's thread before you merge.
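
To see which threads still need attention before a merge, you can query GitHub's GraphQL API with the [GitHub CLI](https://cli.github.com). This is a minimal sketch: the function names are hypothetical, it assumes the pull request has no more than 100 review threads, and it lists every unresolved thread, not only Claude's.

```bash
# Hypothetical helper: unresolved_threads OWNER REPO PR_NUMBER
# Prints "thread-id path:line" for each unresolved thread.
# Assumption: the first 100 threads cover the whole pull request.
unresolved_threads() {
  gh api graphql -f owner="$1" -f name="$2" -F number="$3" -f query='
    query($owner: String!, $name: String!, $number: Int!) {
      repository(owner: $owner, name: $name) {
        pullRequest(number: $number) {
          reviewThreads(first: 100) {
            nodes { id isResolved path line }
          }
        }
      }
    }' --jq '.data.repository.pullRequest.reviewThreads.nodes[]
      | select(.isResolved | not)
      | "\(.id) \(.path):\(.line // "-")"'
}

# Hypothetical helper: resolve_thread THREAD_ID
# Marks one review thread as resolved, which dismisses its finding.
resolve_thread() {
  gh api graphql -f id="$1" -f query='
    mutation($id: ID!) {
      resolveReviewThread(input: {threadId: $id}) {
        thread { isResolved }
      }
    }'
}
```

Run `unresolved_threads OWNER REPO 42`, then pass a printed thread ID to `resolve_thread`. A thread with no current line prints `-` in place of the line number.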

## Check run output

Open the pull request's **Checks** tab and select **Claude Code Review** to see the findings in one table sorted by severity, including any finding whose inline comment GitHub rejected:

| Severity | File:Line | Issue |
| - | - | - |
| 🔴 Important | `src/auth/session.ts:142` | Token refresh races with logout, leaving stale sessions active |
| 🟡 Nit | `src/auth/session.ts:88` | `parseExpiry` silently returns 0 on malformed input |

A finding that points to a specific line but wasn't posted as an inline comment appears as an annotation on that line in the **Files changed** tab. Important findings show in red, nits in yellow, and pre-existing bugs in gray.
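
You can also read these annotations from a terminal through GitHub's check run annotations endpoint. This sketch uses a hypothetical function name.

```bash
# Hypothetical helper: review_annotations OWNER/REPO CHECK_RUN_ID
# Prints one tab-separated row per annotation: level, path:line, message.
review_annotations() {
  gh api --paginate "repos/$1/check-runs/$2/annotations" \
    --jq '.[] | [.annotation_level, "\(.path):\(.start_line)", .message] | @tsv'
}
```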

The check run concludes as neutral, or as skipped after some pushes that [keep the earlier result](#when-a-push-keeps-the-earlier-result). GitHub counts both as passing for a required check, so requiring this check doesn't block a merge on open findings. For missing findings or reviews, see [Troubleshoot Code Review](/docs/en/code-review-troubleshooting).

### When a push keeps the earlier result

If the check run has one of these titles after you push, Code Review kept the result of an earlier review instead of starting a new one:

* **Code review skipped — no new changes**: no [Important](#severity-levels) finding from the earlier review is still open, so you don't need a new review
* **Code review not repeated — earlier findings still open**: to start a new review, push a fix for an open Important finding, or [resolve its thread](#respond-to-findings) and push again. If Claude Approvals reopens the thread, the title stays after your next push. Push a fix, or ask someone [whose resolve counts](/docs/en/approvals-policy#findings) to resolve it, then push again.

On github.com, Code Review can keep a result when both of these hold:

* The pull request still adds and removes the same lines, as after an empty commit, a clean merge of the base branch, or a clean rebase
* Nobody has resolved an Important finding's thread since the earlier review

To get a new review anyway, comment [`@claude review`](#comment-commands) or click **Re-run** on the check run.
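
To estimate locally whether a push still adds and removes the same lines, compare the added and removed lines before and after it. This is a rough approximation with hypothetical function names, not the comparison Code Review itself runs, and it assumes both head commits exist in your clone.

```bash
# Hypothetical helper: changed_lines BASE HEAD
# Keeps only added lines, removed lines, and file name headers. Hunk headers
# are dropped because their line numbers shift after a rebase or merge.
changed_lines() {
  git diff --no-color "$1...$2" | grep -E '^[+-]' || true
}

# Hypothetical helper: same_changes BASE OLD_HEAD NEW_HEAD
# Succeeds when both heads add and remove the same lines.
# Assumption: this only approximates the check that Code Review makes.
same_changes() {
  [ "$(changed_lines "$1" "$2")" = "$(changed_lines "$1" "$3")" ]
}
```

The three-dot range diffs each head against its merge base with the base branch, so changes that came in from the base branch don't count. After a rebase, run `same_changes origin/main OLD_SHA HEAD`, where `origin/main` stands in for your base branch.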

### Read the result from a script

To gate a merge or post a summary from your own CI, read the count of findings at each [severity level](#severity-levels) from the `Claude Code Review` check run. The first line of its Details text, the severity line, is an HTML comment that contains the counts as JSON.

The `normal` key counts Important findings, two in this example:

```text
<!-- code-review-severity: {"nit":1,"normal":2,"pre_existing":0} -->
```

If you write your own parser, take the counts from the first line only, because later lines can include file names from the pull request.
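
The following minimal sketch shows a parser that ignores everything after the first line. The function name is hypothetical, and it assumes the JSON stays a flat object of integer counts, as in the example severity line.

```bash
# Hypothetical helper: severity_count KEY < details-text
# Prints the count for KEY (nit, normal, or pre_existing).
severity_count() {
  # Match line 1 only, so text on later lines can't supply the counts.
  json=$(sed -n '1s/^<!-- code-review-severity: \(.*\) -->$/\1/p')
  # Assumption: the JSON is flat and every value is an integer.
  count=$(printf '%s\n' "$json" | sed -n "s/.*\"$1\": *\([0-9][0-9]*\).*/\1/p")
  if [ -z "$count" ]; then
    echo "no severity line" >&2
    return 1
  fi
  echo "$count"
}

# The second line imitates a severity line and is ignored.
printf '%s\n' \
  '<!-- code-review-severity: {"nit":1,"normal":2,"pre_existing":0} -->' \
  '<!-- code-review-severity: {"nit":0,"normal":0,"pre_existing":0} -->' \
  | severity_count normal   # prints 2
```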

Use the [GitHub CLI](https://cli.github.com) to find the check run's ID, read its counts, and act on them:

**1. Find the check run ID**

From your shell, list the commit's check runs and take the `id` of the `Claude Code Review` run. Replace `OWNER` and `REPO` with your repository owner and name, and `<commit-sha>` with the pull request's head commit:

```bash theme={null}
gh api repos/OWNER/REPO/commits/<commit-sha>/check-runs --jq '.check_runs[] | {id, name}'
```

If the commit has had more than one `Claude Code Review` run, such as after a **Re-run**, GitHub lists only the newest.
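
In a script, you can look up the head commit and filter by name so that only the ID is printed. This sketch uses a hypothetical function name and GitHub's `check_name` query parameter.

```bash
# Hypothetical helper: review_run_id OWNER/REPO PR_NUMBER
# Prints the ID of the Claude Code Review run on the head commit,
# or nothing when that commit has no such run.
review_run_id() {
  sha=$(gh pr view "$2" --repo "$1" --json headRefOid --jq .headRefOid) || return 1
  gh api "repos/$1/commits/$sha/check-runs?check_name=Claude%20Code%20Review" \
    --jq '.check_runs[0].id // empty'
}
```

For example, `CHECK_RUN_ID=$(review_run_id OWNER/REPO 42)` stores the ID for later commands.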

**2. Read the severity counts**

Read the counts from the check run's `output.text` field, which holds the Details text. Replace `CHECK_RUN_ID` with the ID:

```bash
# Parse the JSON from the first line only, or fail if that line has no counts
gh api repos/OWNER/REPO/check-runs/CHECK_RUN_ID --jq '
  (.output.text | split("\n") | first
    | scan("^<!-- code-review-severity: (.*) -->$")[0] | fromjson)?
  // error("no severity line")'
```

This prints a JSON object with one count per severity and its keys in alphabetical order, for example `{"nit": 1, "normal": 2, "pre_existing": 0}`. The counts include findings from earlier reviews of the pull request whose threads are still open, except on a check run that [kept an earlier result](#when-a-push-keeps-the-earlier-result).

Under the title `Code review skipped — no new changes`, the counts leave out nits and pre-existing findings from earlier reviews that are still open. That title appears only when no Important finding from the earlier review is still open.

**3. Act on the result**

Have your script handle these cases in order:

* **The title starts with `Code review not repeated`**: Code Review [kept an earlier result](#when-a-push-keeps-the-earlier-result) whose Important findings are still open, and the check run omits the severity line. Read the title before the counts, with `gh api repos/OWNER/REPO/check-runs/CHECK_RUN_ID --jq .output.title`. Fail the job if you want to gate the merge.
* **The title ends with `no new changes`**: let the job pass without reading the counts.
* **`normal` is above zero**: fail the job if you want to gate the merge. The `normal` key holds the count of Important findings, so Claude found at least one bug worth fixing before merge. To print only that count, add `| .normal` before the closing single quote.
* **The severity line is missing**: the command prints an error that contains `no severity line` instead of counts, and exits with a non-zero status. Treat that as no verdict rather than as zero findings.

Under the title `Code review skipped: PR Steward's own push`, the counts are copied from the last review. They can include findings that PR Steward has since fixed, and they omit any problems in the [commits that Code Review skipped](/docs/en/pr-steward-setup#skip-code-review-on-pr-steward’s-pushes). To update the counts, comment `@claude review`. To require a review of those commits before the merge, fail the job on this title.
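
These cases can be sketched as one gate script. The function names and the verdict words `pass`, `fail`, and `no-verdict` are hypothetical, and the sketch assumes you want to gate the merge and to fail on PR Steward's skipped pushes.

```bash
# Hypothetical helper: gate_verdict TITLE IMPORTANT_COUNT
# Pass an empty count when the severity line is missing.
gate_verdict() {
  # Titles come first, because some of them make the counts absent or stale.
  case "$1" in
    "Code review not repeated"*) echo fail; return ;;
    *"no new changes") echo pass; return ;;
    # Assumption: you require a review of the commits PR Steward pushed.
    "Code review skipped: PR Steward"*) echo fail; return ;;
  esac
  if [ -z "$2" ]; then
    echo no-verdict
  elif [ "$2" -gt 0 ]; then
    echo fail
  else
    echo pass
  fi
}

# Hypothetical helper: gate_check_run OWNER/REPO CHECK_RUN_ID
# Reads the title and the Important count, then prints the verdict.
gate_check_run() {
  endpoint="repos/$1/check-runs/$2"
  title=$(gh api "$endpoint" --jq .output.title) || return 1
  normal=$(gh api "$endpoint" --jq '
    (.output.text | split("\n") | first
      | scan("^<!-- code-review-severity: (.*) -->$")[0] | fromjson)?
    // error("no severity line") | .normal' 2>/dev/null) || normal=""
  gate_verdict "$title" "$normal"
}
```

A CI step such as `[ "$(gate_check_run OWNER/REPO CHECK_RUN_ID)" = pass ]` succeeds only on `pass`, so a missing severity line never counts as zero findings.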

## Request a review

If your pull request is a draft or comes from a fork, automatic reviews skip it, so [request the review with a comment command](#review-drafts-and-pull-requests-from-forks). To get a review on your pull request, do one of these:

* **Open it or mark it ready**: in a repository set to **Once after PR creation** or **After every push**, a review starts when you open or reopen the pull request, or mark a draft ready for review.
* **Comment a command**: post [`@claude review`](#comment-commands) on the pull request.
* **Push a commit**: in a repository set to **After every push**, or on a pull request you subscribed with `@claude review always`, a review starts when you push. If your pull request still adds and removes the same lines after the push, Code Review can [keep the earlier result](#when-a-push-keeps-the-earlier-result) instead.
* **Click Re-run**: after a review fails or times out, [run the review again](/docs/en/code-review-troubleshooting#retrigger-a-failed-or-timed-out-review) from the check run. You can also click **Re-run** after a push that [kept the earlier result](#when-a-push-keeps-the-earlier-result). **Re-run** works only on pull requests from a branch in the same repository.
* **Wait for the automatic retry**: a review whose session was interrupted is retried once automatically. The [check run's summary](/docs/en/code-review-troubleshooting#retrigger-a-failed-or-timed-out-review) says when that's happening.

### Comment commands

Post one of these commands as a comment on the pull request:

| Command | What it does | When to use it |
| :- | :- | :- |
| `@claude review` | Starts a single review | You want one review now, such as on a pull request in a repository set to **Manual**, or another review right away in the other modes |
| `@claude review always` | Starts a review and subscribes the PR to push-triggered reviews going forward | You want subsequent pushes to start reviews, such as on a high-priority PR in a repository set to **Manual** |
| `@claude review once` | Same as `@claude review`: starts a single review without subscribing | The same cases as `@claude review` |
| `@claude review stop` | Ends the PR's subscription to push-triggered reviews, without starting a review or canceling one that's already running. Claude replies with a comment instead of a check run. | You subscribed a PR with `@claude review always` in a repository set to **Manual** or **Once after PR creation**, and no longer want each push to start a review |
| `@claude review off` or `@claude review pause` | Same as `@claude review stop` | The same cases as `@claude review stop` |
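
You can post these commands from a terminal with `gh pr comment`, which creates a top-level comment. This sketch uses a hypothetical function name and assumes `gh` is signed in as you rather than as a bot.

```bash
# Hypothetical helper: claude_review OWNER/REPO PR_NUMBER [OPTION]
# Assumption: gh is authenticated as a person with write access.
claude_review() {
  # Reject typos, since a misspelled "stop" would start a review instead.
  case "${3:-}" in
    ""|always|once|stop|off|pause) ;;
    *) echo "unknown option: $3" >&2; return 2 ;;
  esac
  gh pr comment "$2" --repo "$1" --body "@claude review${3:+ $3}"
}
```

For example, `claude_review OWNER/REPO 42 always` posts `@claude review always` on pull request 42.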

For any comment command to take effect, meet all of these conditions:

* Post it as a new top-level pull request comment, not an inline comment on a diff line and not the body of a review. Editing an earlier comment doesn't count.
* Put the whole command on one line at the start of the comment. Other text can follow it. If `always` or `stop` is misspelled or on a later line, Claude reads the comment as a plain `@claude review` and starts a single review. Capitalization doesn't matter.
* Have write, maintain, or admin permission on the repository. Claude checks this with GitHub for each person who comments, and comments from bots don't start reviews.
* Comment while the pull request is open.
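
The one-line rule for commands can be sketched as a small classifier. This models the documented behavior and isn't Claude's own parser: the function name and result words are hypothetical, and it assumes the words are separated by spaces.

```bash
# Hypothetical helper: review_command COMMENT_BODY
# Prints single, subscribe, unsubscribe, or none.
review_command() {
  # Only the first line counts, and capitalization doesn't matter.
  first=$(printf '%s\n' "$1" | sed -n 1p | tr -d '\r' | tr '[:upper:]' '[:lower:]')
  case "$first" in
    "@claude review"|"@claude review "*) ;;
    *) echo none; return ;;
  esac
  # Assumption: the option is the third space-separated word.
  case "$(printf '%s\n' "$first" | awk '{print $3}')" in
    always) echo subscribe ;;
    stop|off|pause) echo unsubscribe ;;
    *) echo single ;;
  esac
}

review_command '@Claude Review Always'   # prints subscribe
review_command '@claude review stpo'     # prints single
```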

To confirm that Code Review accepted your review request, look for a **Claude Code Review** check run on the pull request with the title **Code review queued...**. The title changes to **Code review in progress...** when the review starts. If a review is already running on the pull request's latest commit, wait for that review to finish before you request another.
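
A script can read the same titles to tell whether a review is queued or running on a commit. This sketch uses a hypothetical function name and assumes these titles appear in the check run's `output.title` field.

```bash
# Hypothetical helper: review_is_running OWNER/REPO COMMIT_SHA
# Succeeds while the newest review on the commit is queued or in progress.
# Assumption: the titles shown on GitHub match output.title.
review_is_running() {
  title=$(gh api "repos/$1/commits/$2/check-runs?check_name=Claude%20Code%20Review" \
    --jq '.check_runs[0].output.title // ""') || return 2
  case "$title" in
    "Code review queued"*|"Code review in progress"*) return 0 ;;
    *) return 1 ;;
  esac
}
```

Call it with the pull request's latest commit, either after you comment to confirm the request, or before you comment to avoid requesting a review while one is running.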

In a repository set to **After every push**, you keep getting reviews on pushes after you comment `@claude review stop`. To stop those reviews on one pull request, convert it to a [draft](#review-drafts-and-pull-requests-from-forks). When you mark it ready for review again, a review starts.
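
With the GitHub CLI, the draft toggle is one command each way. The function names in this sketch are hypothetical, and it assumes your GitHub plan supports draft pull requests for the repository.

```bash
# Hypothetical helper: pause_reviews OWNER/REPO PR_NUMBER
# Converts the pull request to a draft, which automatic reviews skip.
# Assumption: the repository supports draft pull requests.
pause_reviews() {
  gh pr ready "$2" --repo "$1" --undo
}

# Hypothetical helper: resume_reviews OWNER/REPO PR_NUMBER
# Marks the pull request ready for review, which starts a review.
resume_reviews() {
  gh pr ready "$2" --repo "$1"
}
```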

> [!NOTE]
>
> Before a July 2026 update, `@claude review` subscribed the PR to push-triggered reviews. If you relied on that behavior, comment `@claude review always` instead.

### What a later review covers

A later review that starts on its own, such as after a push, focuses on what changed since the last review and posts fewer [nits and pre-existing findings](#severity-levels). To see whether it left findings out as a result, look in the review body for a sentence that counts them:

* **Findings on code that hasn't changed since the last review**: the sentence ends "outside the scope of this re-review and not posted"
* **Nits and pre-existing findings**: the sentence ends "found and not posted"

To get a review that reports these kinds of findings, comment [`@claude review`](#comment-commands). It covers the whole pull request again.
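
To find those sentences without opening each review, you can search the review bodies for the two endings. This sketch uses a hypothetical function name, searches every review on the pull request, and assumes each sentence stays on one line.

```bash
# Hypothetical helper: omitted_findings OWNER/REPO PR_NUMBER
# Prints each review body line that counts findings left out.
# Exits non-zero when no line matches.
# Assumption: neither sentence wraps across lines.
omitted_findings() {
  gh api --paginate "repos/$1/pulls/$2/reviews" --jq '.[].body' \
    | grep -E 'outside the scope of this re-review and not posted|found and not posted'
}
```

GitHub returns reviews in chronological order, so the last lines printed come from the most recent review that left findings out.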

### Review drafts and pull requests from forks

Automatic reviews skip both of these, so request the review with a comment command:

* **Draft pull requests**: a comment command runs on a draft, so you can request a review before you mark the pull request ready. If you comment `@claude review always` on a draft, the subscription takes effect once you mark the pull request ready.
* **Pull requests from forks**: the [conditions for comment commands](#comment-commands) still apply, and you need write access to the base repository.

On a pull request from a fork, comment `@claude review` for each review, even after `@claude review always`.
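
To check whether a pull request falls into either group, you can read its draft and fork status. This is a minimal sketch with a hypothetical function name, and it doesn't consider the repository's review setting, such as **Manual**.

```bash
# Hypothetical helper: skipped_by_auto_review OWNER/REPO PR_NUMBER
# Succeeds when the pull request is a draft or comes from a fork.
skipped_by_auto_review() {
  [ "$(gh pr view "$2" --repo "$1" --json isDraft,isCrossRepository \
    --jq '.isDraft or .isCrossRepository')" = true ]
}
```

For example, `skipped_by_auto_review OWNER/REPO 42 && gh pr comment 42 --repo OWNER/REPO --body '@claude review'` requests a review only for a draft or a fork.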

### Use Code Review alongside the Claude Code GitHub Action

If the repository also runs the [Claude Code GitHub Action](/docs/en/github-actions) in interactive mode with its default `@claude` trigger phrase, you start the Action as well when you comment `@claude review`. To keep the two apart, set the Action's `trigger_phrase` input to a different phrase.

Also replace each `@claude` in your workflow's `if` condition with the new phrase, so that the Action starts on that phrase instead.
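
The following workflow fragment sketches both changes. The phrase `/claude-action`, the job name, the action version, and the secret name are assumptions, and it leaves out the triggers, permissions, and checkout step that your workflow already has.

```yaml
jobs:
  claude:
    # Hypothetical phrase: a comment with only "@claude review" doesn't match
    if: contains(github.event.comment.body, '/claude-action')
    runs-on: ubuntu-latest
    steps:
      # Assumption: keep the version and credentials your workflow uses today
      - uses: anthropics/claude-code-action@v1
        with:
          anthropic_api_key: ${{ secrets.ANTHROPIC_API_KEY }}
          # Use the same phrase as the if condition
          trigger_phrase: "/claude-action"
```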

## Related resources

* [Troubleshoot Code Review](/docs/en/code-review-troubleshooting): a review that didn't start, failed, or was skipped for budget
* [Code Review](/docs/en/code-review): what the service is and how a review runs
* [Set up Code Review](/docs/en/code-review-setup): for Owners and Claude Ship admins, turn on Code Review and choose when reviews run and at what level
* [Customize Code Review](/docs/en/code-review-customize): change what Claude flags with `REVIEW.md` and `CLAUDE.md`
* [Code Review costs and usage](/docs/en/code-review-costs): how reviews are billed and where the spend limit is set
* [Review locally with `/code-review`](/docs/en/code-review-local): run a review of your branch from a Claude Code session