# Set up Code Review
Source: https://code.claude.com/docs/en/code-review-setup

Turn on Code Review for your Claude organization: connect GitHub, install the Claude GitHub App, choose repositories, and set when reviews run.

An Owner or [Claude Ship admin](/docs/en/claude-ship#delegate-claude-ship-administration) of your Claude organization turns on Code Review in [**Organization settings > Claude Ship**](https://claude.ai/admin-settings/claude-ship#code-review) on claude.ai. Reviews run on Anthropic infrastructure, so you don't add workflow files to your repositories.

After setup, an Owner or Claude Ship admin chooses how thorough reviews are and when they run in each repository. Higher review levels and more frequent reviews both cost more. See [Code Review costs](/docs/en/code-review-costs#pricing).

## What you need to turn on Code Review

First check that your organization [qualifies for Code Review](/docs/en/code-review#availability). Then make sure you have the following access, or can get help from someone who does:

| Access | Needed for |
| :- | :- |
| [Owner role](/docs/en/server-managed-settings#access-control) or the [Claude Ship Admin permission](/docs/en/claude-ship#delegate-claude-ship-administration) in your Claude organization | Turning on Code Review and changing its settings |
| Owner of the GitHub organization | Installing the Claude GitHub App and [linking it to your Claude organization](/docs/en/admin-setup#connected-github-accounts). If that's someone else, have them install and link the app before you start |
| Write access to each repository you add, from the GitHub account you connect to Claude | Adding the repository |
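
If you plan to add many repositories, you can check the write access requirement before you start. This minimal sketch isn't part of Code Review setup: it calls GitHub's REST endpoint for a repository, which reports write access as the `push` permission. It assumes github.com and a token for the GitHub account you connect to Claude, and the function names are hypothetical.

```python
import json
import urllib.request

# Assumption: github.com. GitHub Enterprise Server uses a different base URL.
API = "https://api.github.com"


def fetch_repo(full_name: str, token: str) -> dict:
    """Hypothetical helper: fetch one repository, named as "owner/name"."""
    request = urllib.request.Request(
        f"{API}/repos/{full_name}",
        headers={
            "Authorization": f"Bearer {token}",
            "Accept": "application/vnd.github+json",
        },
    )
    with urllib.request.urlopen(request) as response:
        return json.load(response)


def has_write_access(repo: dict) -> bool:
    """Return True if the response shows write access for the token's account."""
    # GitHub reports write access as the "push" permission.
    return bool(repo.get("permissions", {}).get("push"))


def missing_write_access(names: list, token: str, fetch=fetch_repo) -> list:
    """Return the repositories the account can read but can't write to."""
    return [name for name in names if not has_write_access(fetch(name, token))]
```

Call `missing_write_access` with your repository names and token, then request write access to anything it returns. If the token can't see a repository at all, `urlopen` raises `urllib.error.HTTPError` instead.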

## Turn on Code Review

**1. Turn on the switch under Review**

Go to [**Organization settings > Claude Ship**](https://claude.ai/admin-settings/claude-ship#code-review) and turn on the switch under **Review**. In the **Turn on Code review** dialog, click **Turn on**.

If your organization already has the Claude GitHub App linked or repositories added, no other dialog follows and Code Review is on. Go to [Add more repositories](#add-more-repositories), then come back for step 6 to verify the setup.

**2. Connect your GitHub account**

If a **Connect GitHub** dialog opens, click **Connect**. If your organization uses GitHub Enterprise Server, select your instance in the dialog first. GitHub asks you to authorize Claude, then returns you to the admin page with the **Add a repository** dialog open.

If **Add a repository** opened straight away, your account is already connected, so go on to the next step.

**3. Install the Claude GitHub App**

If the repositories you want are listed in the **Add a repository** dialog, or you find them by searching there, go on to the next step. Otherwise, install the Claude GitHub App, because the dialog lists only repositories the app can access:

* Click **Install GitHub App**. When no repositories are listed, the option is a button in the dialog. Otherwise, find it at the bottom of the dialog's GitHub organization filter menu. GitHub's install page opens in a new tab.
* Pick the GitHub organization that owns the repositories.
* Choose which repositories the app can access.
* Approve the requested permissions. They're broader than a review needs, and other Claude features, such as [GitHub Actions](/docs/en/github-actions), share them. See [what a review can access](/docs/en/code-review#what-a-review-can-access) and the [full permission list](/docs/en/github-actions#github-app-permissions).
* When the install completes, the tab returns to Claude. If it shows a **Finish connecting GitHub** button, click it to link the installation to your Claude organization.
* Go back to the admin page's tab, where the list in the dialog refreshes.

**4. Choose repositories**

Select the repositories you want reviewed, then click the button that adds them, which reads **Add 2 repositories** when you've selected two. You need write access to each repository from the GitHub account you connected. You can [add more repositories](#add-more-repositories) later.

**5. Click Turn on**

In the **Choose what Claude does on these repositories** dialog, leave the **Code review** checkbox selected. If the **Steward** checkbox is selected and you can change it, clear it unless you also want [PR Steward](/docs/en/pr-steward) on these repositories. Then click **Turn on**.

If you close the dialog any other way, your repositories stay added. To turn on Code Review afterward, use the switch under **Review** again.

Each repository starts with **Review runs** set to **After every push**, the option that runs the most reviews. To run fewer, [set when reviews run](#set-when-reviews-run).

**6. Verify with a test pull request**

Open a test pull request that's ready for review in one of the repositories you added. A check run named **Claude Code Review** appears within a few minutes. If you already set the repository to **Manual (@claude review)**, comment `@claude review` on the pull request to start the first review.

If no check run appears, see [No check run appears on the test pull request](/docs/en/code-review-troubleshooting#no-check-run-appears-on-the-test-pull-request).
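
You can also watch for the check run from a script. This sketch polls GitHub's REST endpoint that lists check runs for a commit, filtered by name. It assumes github.com, a token that can read the repository's checks, and that the check run is attached to the pull request's head commit. The function names and the polling interval are hypothetical.

```python
import json
import time
import urllib.parse
import urllib.request

API = "https://api.github.com"  # Assumption: github.com
CHECK_NAME = "Claude Code Review"


def check_runs_url(repo: str, sha: str) -> str:
    """Build the URL that lists check runs named CHECK_NAME on one commit."""
    query = urllib.parse.urlencode({"check_name": CHECK_NAME})
    return f"{API}/repos/{repo}/commits/{sha}/check-runs?{query}"


def fetch_json(url: str, token: str) -> dict:
    """Hypothetical helper: send an authenticated GET and decode the JSON body."""
    request = urllib.request.Request(
        url,
        headers={
            "Authorization": f"Bearer {token}",
            "Accept": "application/vnd.github+json",
        },
    )
    with urllib.request.urlopen(request) as response:
        return json.load(response)


def wait_for_check(repo, sha, token, attempts=10, delay=30, fetch=fetch_json):
    """Return the first matching check run, or None if none appears in time."""
    # Assumption: sha is the head commit of the test pull request.
    for attempt in range(attempts):
        runs = fetch(check_runs_url(repo, sha), token)["check_runs"]
        if runs:
            return runs[0]
        if attempt < attempts - 1:
            time.sleep(delay)  # Wait before the next poll
    return None
```

With the defaults, the sketch gives up after about four and a half minutes and returns `None`.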

Once the review arrives, point your developers to [Read and request reviews on a pull request](/docs/en/code-review-pull-requests), which covers the severity levels, the comment commands, and how to respond to findings.

## Set defaults for your organization

An Owner or Claude Ship admin decides how thorough reviews are and how often they run. Set both in [**Organization settings > Claude Ship**](https://claude.ai/admin-settings/claude-ship#code-review): the default review level for your Claude organization, and when reviews run for each repository or for [a whole GitHub organization](#cover-a-whole-github-organization).

### Set the default review level

The review level sets how thorough each review is, and a more thorough review costs more. You set one default for the organization and can override it for individual repositories.

| Level | What it trades |
| :- | :- |
| Quick | A lighter pass. The fastest level, at the lowest cost |
| Standard | Balanced depth, speed, and cost. The default level |
| Deep | The most thorough pass. Takes the longest and costs the most |

* **Organization default**: select a level under **Review level** and confirm with **Change level**. Every repository uses this level unless you set a different one for that repository.
* **One repository**: click **Edit** on the repository's row, then select a **Review level** there. To follow the organization's level, select the first option, **Default**. The level saves as soon as you select it.

A new level applies to reviews that start after the change. For what else drives the cost of each review, see [Code Review costs and usage](/docs/en/code-review-costs).
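
The way a repository's level overrides the organization default can be sketched in a few lines. This is an illustration of the rule, not Code Review's implementation. The type, function, and repository names are hypothetical, and `None` stands in for the **Default** option.

```python
from enum import Enum
from typing import Optional


class Level(Enum):
    QUICK = "Quick"
    STANDARD = "Standard"
    DEEP = "Deep"


def effective_level(org_default: Level, repo_level: Optional[Level]) -> Level:
    """Hypothetical helper: pick the level a new review uses."""
    # None means the repository is set to Default and follows the organization.
    return org_default if repo_level is None else repo_level


# Hypothetical repositories: one with its own level, one set to Default.
repo_levels = {"payments": Level.DEEP, "docs-site": None}

print(effective_level(Level.STANDARD, repo_levels["payments"]).value)   # Deep
print(effective_level(Level.STANDARD, repo_levels["docs-site"]).value)  # Standard
```

Changing the organization default affects `docs-site` but not `payments`, which keeps its own level.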

### Set when reviews run

Use each repository's **Review runs** setting to choose when its pull requests get reviewed.

* **Once after PR creation**: a review runs when a pull request is opened, reopened, or marked ready for review.
* **After every push**: a review runs on pushes to the pull request branch, catching new issues as the pull request evolves and auto-resolving threads when you fix flagged issues.
* **Manual (@claude review)**: a review runs on request. Comment [`@claude review`](/docs/en/code-review-pull-requests#comment-commands) to request one, or `@claude review always` to also subscribe the pull request to reviews on subsequent pushes.

Manual is useful for high-traffic repositories where you want to opt specific pull requests into review, or when you want to review pull requests only once they're ready. To compare how each option affects spend, see [How often reviews run](/docs/en/code-review-costs#how-often-reviews-run).

To change the setting on the [**Claude Ship**](https://claude.ai/admin-settings/claude-ship#code-review) page, click **Edit** on the repository's row in the **Repositories** table and select a **Review runs** option:

![A repository's Edit dialog with the Review runs menu open, listing Once after PR creation, After every push, which is selected, and Manual (@claude review).](https://mintcdn.com/claude-code/UCPg5ZI_NTwXUI09/images/code-review-setup-review-runs-light.png?fit=max&auto=format&n=UCPg5ZI_NTwXUI09&q=85&s=3c9f992b3342f07279d9d4c7c10cb027)

Your choice saves as soon as you select it. The **Repositories** table's **Code review** column shows it shortened to Once per PR, Every push, or Manual.

These cases also affect when reviews run:

* **Drafts and pull requests from forks**: whichever option you choose, [automatic reviews skip both](/docs/en/code-review-pull-requests#review-drafts-and-pull-requests-from-forks).
* **New repositories**: a repository you add from the **Add a repository** dialog starts at **After every push**. If its GitHub organization is [covered as a whole](#cover-a-whole-github-organization), it takes that organization row's setting instead.
* **A [Claude Approvals](/docs/en/approvals) policy file**: in a repository that has one, the policy [can start reviews](/docs/en/approvals-setup#what-approvals-costs) that this setting wouldn't start, and [automatic reviews can stop](/docs/en/approvals-policy#advisory).
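
The rules in this section can be sketched as one decision function. It's a simplified model, not Code Review's implementation: the function and event names are hypothetical, it ignores Approvals policies, and it assumes that **After every push** also reviews a pull request when it's opened, reopened, or marked ready.

```python
ONCE = "Once after PR creation"
EVERY_PUSH = "After every push"
MANUAL = "Manual (@claude review)"

# Hypothetical event names for the moments a pull request becomes reviewable.
OPEN_EVENTS = {"opened", "reopened", "ready_for_review"}


def review_starts(setting, event, *, draft=False, fork=False, subscribed=False):
    """Return True if this event starts a review. Ignores Approvals policies."""
    if event == "review_comment":
        # Assumption: the commenter is allowed to request a review.
        return True
    if draft or fork:
        return False  # Automatic reviews skip drafts and forks
    if event == "push":
        # subscribed is True after an "@claude review always" comment.
        return setting == EVERY_PUSH or subscribed
    if event in OPEN_EVENTS:
        # Assumption: After every push also reviews on these events.
        return setting != MANUAL
    return False


print(review_starts(ONCE, "push"))                      # False
print(review_starts(MANUAL, "push", subscribed=True))   # True
print(review_starts(EVERY_PUSH, "opened", draft=True))  # False
```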

### Turn tip comments on or off

A tip comment is a short comment Claude posts on a pull request when no review starts, saying why and what to do next. **Show tips on pull requests** is on by default. With it on, Claude posts a tip in each of these cases:

* **The repository is set to Manual**: the tip explains how to request a review with a comment.
* **The pull request comes from a fork**: the tip explains that a maintainer can request the review.
* **A bot comments `@claude review`, or someone without write access comments it on someone else's pull request**: the tip explains who can request a review.
* **The GitHub organization isn't linked to your Claude organization**: the tip explains that reviews are paused and how to link the organization.

Turn the setting off to stop these comments.
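
As a rough model, the four cases map to conditions on a pull request where no review started. The names in this sketch are hypothetical, and because this page doesn't say which tip wins when several cases apply, it returns every matching topic.

```python
from dataclasses import dataclass


@dataclass
class NoReview:
    """Hypothetical summary of a pull request where no review started."""
    manual: bool = False
    from_fork: bool = False
    org_linked: bool = True
    requested: bool = False  # Someone commented "@claude review"
    by_bot: bool = False
    by_writer: bool = True   # The commenter has write access
    by_author: bool = False  # The commenter opened the pull request


def tip_topics(pr: NoReview, show_tips: bool = True) -> list:
    """Return the topic of every tip case that matches."""
    if not show_tips:
        return []
    topics = []
    if pr.manual:
        topics.append("how to request a review")
    if pr.from_fork:
        topics.append("a maintainer can request the review")
    # A bot, or a non-writer commenting on someone else's pull request.
    if pr.requested and (pr.by_bot or not (pr.by_writer or pr.by_author)):
        topics.append("who can request a review")
    if not pr.org_linked:
        topics.append("reviews are paused; how to link the organization")
    return topics


print(tip_topics(NoReview(requested=True, by_bot=True)))  # ['who can request a review']
```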

### What developers can change

Developers ask an Owner or [Claude Ship admin](/docs/en/claude-ship#delegate-claude-ship-administration) to change the review level, the **Review runs** setting, or which repositories get reviews. From GitHub, developers can take these actions themselves:

* **Request a review**: comment [`@claude review`](/docs/en/code-review-pull-requests#comment-commands) on a pull request. This needs write access to the repository, and it works on [drafts and pull requests from forks](/docs/en/code-review-pull-requests#review-drafts-and-pull-requests-from-forks), which automatic reviews skip.
* **Subscribe one pull request to a review on each push**: comment `@claude review always` on a pull request that isn't [a draft or from a fork](/docs/en/code-review-pull-requests#review-drafts-and-pull-requests-from-forks). Use this when the repository doesn't already review every push, such as one set to Manual.
* **Change what reviews flag**: commit [`REVIEW.md` and `CLAUDE.md` files](/docs/en/code-review-customize) to the repository, for example to add a check.

Reviews that developers request are [billed to your organization](/docs/en/code-review-costs#pricing). To limit what Code Review spends in a month, see [Limit your spend](/docs/en/code-review-costs#limit-your-spend).

## Manage repositories

You can [add repositories](#add-more-repositories), [cover a whole GitHub organization](#cover-a-whole-github-organization), or [turn off Code Review or remove a repository](#turn-off-code-review-or-remove-a-repository).

### Add more repositories

To add repositories after setup, click **Add** above the **Repositories** table in [**Organization settings > Claude Ship**](https://claude.ai/admin-settings/claude-ship#code-review). The **Add a repository** dialog opens.

Select repositories and click the button that adds them, which reads **Add 2 repositories** when you've selected two.

These cases need a different or extra step:

* **A Connect GitHub dialog opens first**: follow the step [Connect your GitHub account](#turn-on-code-review), which ends with **Add a repository** open.
* **A repository isn't listed**: see [A repository isn't listed in Add a repository](/docs/en/code-review-troubleshooting#a-repository-isn’t-listed-in-add-a-repository).
* **You want every repository in a GitHub organization**: [cover the organization](#cover-a-whole-github-organization).
* **These are your organization's first repositories**: the **Choose what Claude does on these repositories** dialog follows. Set its checkboxes as in the step [Click Turn on](#turn-on-code-review), then click its button, which reads **Turn on** or **Done**. Either way, Code Review is on afterward.

### Cover a whole GitHub organization

To turn on Code Review for every repository in a GitHub organization, set **Review runs** on the organization's row in the **Repositories** table. Code Review then covers every repository in that organization that the Claude GitHub App can access, including repositories added later. This can raise spend significantly. All of these conditions must be met:

* The GitHub account you connected to Claude is an owner of that GitHub organization.
* The organization is on github.com. Personal GitHub accounts aren't eligible.
* A [monthly spend limit](/docs/en/code-review-costs#limit-your-spend) is set, for your Claude organization or for Code Review.

To cover the organization, click **Edit** on its row, select a **Review runs** option, and confirm. The options are the three from [Set when reviews run](#set-when-reviews-run) plus **Off**.

After you confirm, these changes take effect:

* **Selected repositories**: if the Claude GitHub App was installed on selected repositories rather than all of them, Claude reviews only those repositories. To cover the rest, change the app's repository access on GitHub.
* **Existing settings**: each time you set the row, every repository in that GitHub organization takes the option you select, including repositories you had set individually. Repositories you turned off on their own rows stay off.
* **Individual changes afterward**: a repository you later set differently from its organization is marked **Custom** in the table.
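
The requirements and effects in this section can be modeled in a short sketch. The class, function, and repository names are hypothetical, and the dictionary holds only repositories the app can access.

```python
from dataclasses import dataclass


@dataclass
class Repo:
    review_runs: str
    switched_off: bool = False  # Turned off on the repository's own row


def can_cover(is_owner, on_github_com, is_personal, has_spend_limit):
    """Return True if every requirement for covering an organization is met."""
    return is_owner and on_github_com and not is_personal and has_spend_limit


def set_org_row(repos: dict, option: str) -> None:
    """Apply the organization row's option, overwriting individual settings."""
    for repo in repos.values():
        if not repo.switched_off:  # Repositories turned off individually stay off
            repo.review_runs = option


def is_custom(repo: Repo, org_option: str) -> bool:
    return repo.review_runs != org_option


# Hypothetical repositories in one GitHub organization.
repos = {
    "api": Repo("Manual"),
    "web": Repo("Every push"),
    "legacy": Repo("Every push", switched_off=True),
}

set_org_row(repos, "Once per PR")
print(repos["api"].review_runs)      # Once per PR
print(repos["legacy"].switched_off)  # True

repos["web"].review_runs = "Manual"  # An individual change afterward
print(is_custom(repos["web"], "Once per PR"))  # True
```

Setting the row again would overwrite the individual change to `web`, so reapply per-repository choices after each change to the row.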

### Turn off Code Review or remove a repository

In [**Organization settings > Claude Ship**](https://claude.ai/admin-settings/claude-ship#code-review), you can turn off Code Review for one repository, a GitHub organization, or everything, or remove a repository:

* **One repository, keeping it in the list**: click **Edit** on its row and turn off **Code review**. The table shows the repository as Off.
* **One repository, removing it**: click **Edit** on its row, then **Remove repository** at the bottom of the dialog. Another Claude organization can then set up that repository. You can't remove a repository while its GitHub organization is covered as a whole. Turn off its **Code review** switch instead.
* **A whole GitHub organization**: click **Edit** on the organization's row and select **Off**. This also turns off repositories in that organization that you added one at a time.
* **Everything**: turn off the switch under **Review**. Your repository list stays so you can turn the switch back on later.

Even with a repository's **Code review** switch off, or with the switch under **Review** off, a [Claude Approvals](/docs/en/approvals-setup#what-approvals-costs) policy can still start billed reviews. To stop those reviews, change the policy or [turn off Approvals](/docs/en/approvals-setup#turn-off-approvals). Code Review's spend limit applies to these reviews too.
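
To see why turning off the switches may not stop all spend, consider this small model of what can start a billed review in one repository. The function and parameter names are hypothetical, and it reduces the Approvals policy to a single flag.

```python
def review_sources(review_switch_on, repo_switch_on, policy_starts_reviews):
    """Hypothetical helper: list what can start a billed review in a repository."""
    sources = []
    # Code Review needs both the switch under Review and the repository's switch.
    if review_switch_on and repo_switch_on:
        sources.append("Code Review")
    # An Approvals policy doesn't depend on either switch.
    if policy_starts_reviews:
        sources.append("Approvals policy")
    return sources


print(review_sources(False, True, True))   # ['Approvals policy']
print(review_sources(True, False, False))  # []
```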

## Related resources

* [Code Review costs and usage](/docs/en/code-review-costs): how the review level and when reviews run affect spend, how to set a spend limit, and where to see usage
* [Read and request reviews on a pull request](/docs/en/code-review-pull-requests): what developers see on a pull request and the comment commands
* [Customize Code Review](/docs/en/code-review-customize): tune what Claude flags with `REVIEW.md` and `CLAUDE.md`
* [GitHub Enterprise Server](/docs/en/github-enterprise-server): connect a self-hosted GitHub instance before setup