# Troubleshoot Code Review
Source: https://code.claude.com/docs/en/code-review-troubleshooting

Fix a Code Review that didn't start, failed, or was skipped for budget, find missing findings, and resolve setup and `REVIEW.md` problems.

To troubleshoot [Code Review](/docs/en/code-review) on a pull request, start with the **Claude Code Review** check run. Its title says how far the review got.

## Check how far the review got

The following table shows what common titles of the **Claude Code Review** check run on your pull request mean, and what to do:

| Check run title | What it means | What to do |
| :- | :- | :- |
| **Code review queued...** or **Code review in progress...** | The review is waiting to start or running | Wait for the title to change |
| **Code review found no issues** | The review finished and posted no findings | If the pull request had an earlier review, look in the review body for a count of [findings the review omitted](/docs/en/code-review-pull-requests#what-a-later-review-covers) |
| A title that says issues were found | The review finished with findings | If you don't see them on the diff, see [Find issues that aren't showing as inline comments](#find-issues-that-aren’t-showing-as-inline-comments) |
| **Code review skipped — no new changes** | Code Review kept the result of an earlier review after your latest push | To get a review anyway, comment `@claude review` |
| **Code review skipped: PR Steward's own push** | The push wasn't reviewed, because your organization chose to [skip Code Review on PR Steward's pushes](/docs/en/pr-steward-setup#skip-code-review-on-pr-steward’s-pushes) | To get a review anyway, comment `@claude review` |
| **Code review not repeated — earlier findings still open** | Code Review kept the result of an earlier review after your latest push, and Important findings from that review are still open | Push a fix, or to get a review anyway, comment `@claude review`. See [When a push keeps the earlier result](/docs/en/code-review-pull-requests#when-a-push-keeps-the-earlier-result) |
| **Code review failed** or **Code review timed out** | The review didn't finish | To run it again, see [Retrigger a failed or timed-out review](#retrigger-a-failed-or-timed-out-review) |
| **Code review not run: no policy rule uses it** | An automatic review didn't run, because of the repository's Claude Approvals policy | See [Code review not run: no policy rule uses it](#code-review-not-run-no-policy-rule-uses-it) |
| **Code review declined** | The review didn't run | Read the check run's summary. If it names a budget or a spend limit, see [Review didn't run and the PR shows a budget message](#review-didn’t-run-and-the-pr-shows-a-budget-message) |
| No check run | No review started | Comment `@claude review`. If no check run appears after that, see [A comment command didn't start a review](#a-comment-command-didn’t-start-a-review) |
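
To check many pull requests at once, you can turn the table into a lookup. The following is a minimal sketch, assuming that the title shown on the check is the `output.title` field that GitHub's REST API returns from `GET /repos/{owner}/{repo}/commits/{ref}/check-runs`. The `next_step` helper and the sample payload are hypothetical.

```python
import json

CHECK_NAME = "Claude Code Review"
ASK_AGAIN = "Comment @claude review to get a review anyway"

# Each lowercase fragment comes from a title in the table.
NEXT_STEPS = [
    ("queued", "Wait for the title to change"),
    ("in progress", "Wait for the title to change"),
    ("found no issues", "Check the review body for a count of omitted findings"),
    ("no new changes", ASK_AGAIN),
    ("pr steward", ASK_AGAIN),
    ("earlier findings still open", "Push a fix, or comment @claude review"),
    ("failed", "Retrigger the review"),
    ("timed out", "Retrigger the review"),
    ("no policy rule uses it", "Check the Claude Approvals policy"),
    ("declined", "Read the summary for a budget or spend limit"),
]


def next_step(payload: str) -> str:
    """Hypothetical helper: map a check-runs API response to a next step."""
    runs = json.loads(payload)["check_runs"]
    run = next((r for r in runs if r["name"] == CHECK_NAME), None)
    if run is None:
        return "No review started: comment @claude review"
    # Assumption: the visible title is output.title, which can be null.
    title = (run["output"]["title"] or "").lower()
    for fragment, step in NEXT_STEPS:
        if fragment in title:
            return step
    # The table gives no exact wording for titles that report findings.
    return "Unlisted title: open the check run and look for findings"


# Hypothetical response, trimmed to the fields used above.
sample = json.dumps(
    {"check_runs": [{"name": CHECK_NAME, "output": {"title": "Code review timed out"}}]}
)
print(next_step(sample))  # Retrigger the review
```

To try it on a real commit, pass it the output of `gh api repos/OWNER/REPO/commits/SHA/check-runs`, where `OWNER`, `REPO`, and `SHA` are placeholders for your own values.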

## A review didn't start

Use this section when no **Claude Code Review** check run appears, when the check run's title says that no review ran, or when Claude posts a comment saying the review was skipped.

### A comment command didn't start a review

After you comment `@claude review`, look for a **Claude Code Review** check run titled **Code review queued...** or **Code review in progress...** on the pull request. An 👀 reaction on your comment doesn't confirm that a review is coming. If no check run appears, check each of these possible causes:

* **Code Review isn't on for this repository**: ask an Owner or [Claude Ship admin](/docs/en/claude-ship#delegate-claude-ship-administration) to [add the repository](/docs/en/code-review-setup#add-more-repositories). If a [Claude Approvals](/docs/en/approvals) policy reads Claude's review, a new comment with only `@claude review` can still start one.
* **The comment doesn't meet a condition**: if you put the command in an inline comment, a review body, or an edit, post it again at the start of a new top-level comment. For the other requirements, see the [conditions for comment commands](/docs/en/code-review-pull-requests#comment-commands).
* **You don't have write access**: you need write, maintain, or admin permission on the repository. On a pull request from a fork, the permission that counts is on the base repository. Unless the pull request is yours, Claude can reply with a [tip](/docs/en/code-review-setup#turn-tip-comments-on-or-off): "No review was started: manual reviews can only be requested by someone with write access to this repository." Ask someone with write access to comment instead.
* **The budget ran out**: Claude posts a comment that begins with "⚠️ Code review skipped". See [Review didn't run and the PR shows a budget message](#review-didn’t-run-and-the-pr-shows-a-budget-message).
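
The placement and permission causes above depend only on the comment and its author, so you can check them before you ask an Owner for help. This is a minimal sketch that covers only the conditions named on this page, not the full list. The `Comment` fields and the `blockers` helper are hypothetical.

```python
from dataclasses import dataclass

COMMAND = "@claude review"
ALLOWED_ROLES = {"write", "maintain", "admin"}


@dataclass
class Comment:
    """Hypothetical description of the comment you posted."""

    body: str
    top_level: bool  # False for an inline comment or a review body
    added_in_edit: bool  # True if the command arrived through an edit
    base_repo_role: str  # your role on the base repository, even for a fork


def blockers(comment: Comment) -> list[str]:
    """Hypothetical helper: list the reasons the comment may not start a review."""
    reasons = []
    if not comment.top_level:
        reasons.append("not a top-level comment")
    if comment.added_in_edit:
        reasons.append("command was added in an edit")
    # The command goes at the start of the comment. Capitalization doesn't matter.
    if not comment.body.lower().startswith(COMMAND):
        reasons.append("command is not at the start of the comment")
    if comment.base_repo_role not in ALLOWED_ROLES:
        reasons.append("needs write, maintain, or admin permission")
    return reasons


comment = Comment("Looks good. @claude review", True, False, "read")
for reason in blockers(comment):
    print(reason)
```

An empty result doesn't guarantee a review: Code Review can still be off for the repository, or the budget can be used up.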

### Code review not run: no policy rule uses it

This title on the **Claude Code Review** check means that the repository has a [Claude Approvals](/docs/en/approvals) policy file, and the policy asks for no review on this pull request. To get a review anyway, comment `@claude review` on the pull request. To bring automatic reviews back, [name Code Review in a rule that has a `verdict` and matches the changed files](/docs/en/approvals-policy#advisory).

### Review didn't run and the PR shows a budget message

When your organization's budget can't cover a review, Code Review skips the review and Claude posts a comment on the pull request that begins with "⚠️ Code review skipped". In some of these cases a check run titled **Code review declined** also appears.

The comment's wording tells you why the review was skipped:

* **"has reached its monthly code review spending cap"**: the [monthly spend limit for Code Review](/docs/en/code-review-costs#limit-your-spend) was reached. Reviews resume at the start of the next billing period. To get them sooner, ask an Owner to raise the limit.
* **"monthly spend limit for this repository is used up"**: the [repository's monthly spend limit](/docs/en/code-review-costs#set-a-monthly-spend-limit-for-a-repository) has too little left for another review. Ask an Owner to raise it, or wait for spend to reset on the first of the month (UTC).
* **"has no extra usage available to pay for this review"**: your organization's [usage credits](https://support.claude.com/en/articles/12429409-extra-usage-for-paid-claude-plans) balance is empty, or its overall monthly spend limit was reached. Ask an Owner to [add usage credits or raise that limit](/docs/en/code-review-costs#limit-your-spend).
* **"is too low to start another review"**: what's left of the budget or balance is less than the expected cost of one review. Ask an Owner to [raise the limit or add usage credits](/docs/en/code-review-costs#limit-your-spend).
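
If you triage skipped reviews across several repositories, you can match the comment against these four phrases. The following is a sketch, assuming each phrase appears verbatim in the comment body. The `budget_request` helper and the text around the phrase in the sample comment are hypothetical.

```python
from typing import Optional

MARKER = "Code review skipped"

# Phrase in Claude's comment -> what to ask an Owner for.
REQUESTS = {
    "has reached its monthly code review spending cap":
        "raise the monthly spend limit for Code Review",
    "monthly spend limit for this repository is used up":
        "raise the repository's monthly spend limit",
    "has no extra usage available to pay for this review":
        "add usage credits or raise the overall monthly spend limit",
    "is too low to start another review":
        "raise the limit or add usage credits",
}


def budget_request(body: str) -> Optional[str]:
    """Hypothetical helper: return the request for an Owner, or None if no phrase matches."""
    if MARKER not in body:
        return None
    # Assumption: the phrases appear verbatim, with the same capitalization.
    for phrase, request in REQUESTS.items():
        if phrase in body:
            return request
    return None


# Hypothetical comment: only the marker and the quoted phrase come from this page.
body = "Code review skipped. The balance is too low to start another review."
print(budget_request(body))  # raise the limit or add usage credits
```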

After the budget is restored, comment `@claude review` on the pull request to get the review that was skipped. The [conditions for comment commands](/docs/en/code-review-pull-requests#comment-commands) apply, so the commenter needs write access.

## Retrigger a failed or timed-out review

If the check run's summary says "The review session was interrupted before it could finish. A new review of this commit has been queued automatically.", wait for the new review.

Otherwise, when the check run's title is **Code review failed** or **Code review timed out**, run the review again in one of two ways:

* **Comment `@claude review`**: post it as a top-level comment on the pull request.
* **Click Re-run**: if the pull request isn't [from a fork](/docs/en/code-review-pull-requests#review-drafts-and-pull-requests-from-forks), click **Re-run** on the **Claude Code Review** check in GitHub's **Checks** tab.
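
The choice depends on three things: the summary, the title, and whether the pull request comes from a fork. This is a minimal sketch of that decision, assuming that a fork shows up as different `head.repo` and `base.repo` names in GitHub's pull request API response. The helpers and the repository names are hypothetical.

```python
REQUEUED = "A new review of this commit has been queued automatically."
UNFINISHED = {"Code review failed", "Code review timed out"}


def is_from_fork(pull: dict) -> bool:
    """Hypothetical helper: compare the head and base repositories of a pull request."""
    head_repo = pull["head"]["repo"]
    # Assumption: a null head repository means the fork was deleted.
    if head_repo is None:
        return True
    return head_repo["full_name"] != pull["base"]["repo"]["full_name"]


def retrigger_options(title: str, summary: str, pull: dict) -> list[str]:
    """Hypothetical helper: list the ways to get the review to run again."""
    if REQUEUED in summary:
        return ["wait for the new review"]
    if title not in UNFINISHED:
        return []
    options = ["comment @claude review"]
    if not is_from_fork(pull):
        options.append("click Re-run in the Checks tab")
    return options


# Hypothetical pull request from a fork, trimmed to the fields used above.
fork_pull = {
    "head": {"repo": {"full_name": "contributor/app"}},
    "base": {"repo": {"full_name": "example-org/app"}},
}
print(retrigger_options("Code review failed", "", fork_pull))
# ['comment @claude review']
```

To post the comment from a terminal, `gh pr comment NUMBER --body "@claude review"` adds a top-level comment, where `NUMBER` is a placeholder for your pull request number.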

## Find issues that aren't showing as inline comments

If the check run title says issues were found but you don't see inline review comments on the diff, look for the findings in these other places:

* **Check run table**: open the **Checks** tab and select **Claude Code Review**. The severity table lists findings with their file, line, and summary, including findings whose inline comment GitHub rejected.
* **Files changed annotations**: open the **Files changed** tab on the PR. A finding that has a line but wasn't posted as an inline comment appears there as an annotation on the lines concerned.
* **Whole-file comments**: open the **Conversation** tab on the PR and look for a comment from Claude on a whole file.
* **Review body**: in the **Conversation** tab, look for an **Additional findings** heading in Claude's review.
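
The last three places also have GitHub REST API counterparts, so one pass can gather them. The following is a sketch under these assumptions: the inputs are the parsed responses for the check run's annotations, the pull request's review comments, and its reviews; you already filtered the comments and reviews to Claude's; and a whole-file comment has `subject_type` set to `file`. The `other_findings` helper and the sample data are hypothetical.

```python
HEADING = "Additional findings"


def other_findings(annotations: list, review_comments: list, reviews: list) -> list[str]:
    """Hypothetical helper: gather findings that aren't inline line comments."""
    found = []
    # Annotations on the check run, shown in the Files changed tab.
    for note in annotations:
        found.append(f"annotation {note['path']}:{note['start_line']}: {note['message']}")
    # Assumption: whole-file comments carry subject_type == "file".
    for comment in review_comments:
        if comment.get("subject_type") == "file":
            found.append(f"whole file {comment['path']}: {comment['body']}")
    # Keep everything after the heading text in each review body.
    for review in reviews:
        _, heading, rest = (review.get("body") or "").partition(HEADING)
        if heading:
            found.append("review body: " + rest.strip())
    return found


# Hypothetical responses, trimmed to the fields used above.
annotations = [{"path": "app.py", "start_line": 12, "message": "Unchecked return value"}]
review_comments = [
    {"path": "db.py", "subject_type": "file", "body": "Missing migration"},
    {"path": "app.py", "subject_type": "line", "body": "Already visible inline"},
]
reviews = [{"body": "Summary\n\n### Additional findings\n\nStale config key"}]

for finding in other_findings(annotations, review_comments, reviews):
    print(finding)
```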

## The check run mentions REVIEW.md

A check run can carry messages about `REVIEW.md`, including these four:

* **"This review applied the repository's review instructions (REVIEW.md) from its default branch, which is not protected against direct pushes."**: the review read the root file only. See [Which branch REVIEW.md is read from](/docs/en/code-review-customize#which-branch-review-md-is-read-from) for what protecting the branch changes.
* **"were not applied to this review: branch protection could not be confirmed"**: the review skipped every `REVIEW.md`.
* **"they link to a file this pull request modifies, or carry more links than the review checks"**: the review skipped either the root `REVIEW.md` or as many subdirectory `REVIEW.md` files as the message states. Check each skipped file for the following causes. For the root `REVIEW.md`, also check the [files it includes](/docs/en/code-review-customize#include-other-files-in-review-md):
  * **Too many links**: it carries more than 64 Markdown links. Cut links to [64 or fewer](/docs/en/code-review-customize#include-other-files-in-review-md).
  * **A link the review can't parse**: it has a malformed Markdown link. Fix or remove the link.
  * **A link to a changed file**: it links to a file or folder this pull request changes, and the review couldn't leave out only the lines with that link. Write the rule in `REVIEW.md` itself.
* **"include line(s) in the root REVIEW.md were skipped on this review"**: your root `REVIEW.md` applied, but the files those lines name didn't. Check the lists under [Include other files in REVIEW.md](/docs/en/code-review-customize#include-other-files-in-review-md) and, for a skill, under [Include a skill file](/docs/en/code-review-customize#include-a-skill-file).
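
You can look for the three link causes locally before you push. This is a rough sketch, not the parser the review uses: it assumes inline `[text](target)` links only, so it misses reference-style links, and it treats a `](` that doesn't complete a link as malformed. The `lint_review_md` helper and the sample paths are hypothetical.

```python
import posixpath
import re

MAX_LINKS = 64
# Assumption: only single-line inline links count; the group captures the target.
INLINE_LINK = re.compile(r"\[[^\]\n]*\]\(([^)\s]+)[^)\n]*\)")
EXTERNAL = re.compile(r"[A-Za-z][A-Za-z0-9+.-]*:|//")


def lint_review_md(text: str, review_path: str, changed: list[str]) -> list[str]:
    """Hypothetical helper: report likely reasons a REVIEW.md gets skipped."""
    problems = []
    targets = INLINE_LINK.findall(text)
    if len(targets) > MAX_LINKS:
        problems.append(f"too many links: {len(targets)}")
    # Heuristic: every "](" should belong to a link the pattern matched.
    if text.count("](") > len(targets):
        problems.append("possibly malformed link")

    base = posixpath.dirname(review_path)
    for target in targets:
        path = target.split("#")[0].split("?")[0]
        if not path or EXTERNAL.match(path):
            continue  # same-page anchor or external URL
        # Assumption: a leading slash means the repository root.
        if path.startswith("/"):
            resolved = posixpath.normpath(path.lstrip("/") or ".")
        else:
            resolved = posixpath.normpath(posixpath.join(base, path))
        # Match the file itself, or any changed file inside a linked folder.
        if any(
            resolved == "." or name == resolved or name.startswith(resolved + "/")
            for name in changed
        ):
            problems.append(f"links to a changed path: {resolved}")
    return problems


text = "Follow the [style guide](../docs/style.md#naming)."
print(lint_review_md(text, "api/REVIEW.md", ["docs/style.md"]))
# ['links to a changed path: docs/style.md']
```

You can build `changed` from the output of `git diff --name-only BASE...HEAD`, where `BASE` is a placeholder for the pull request's base branch. A link to a changed path is only a possible cause, because the review skips the file only when it can't leave out just the lines with that link.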

## Setup problems

An Owner or Claude Ship admin can run into these problems while [setting up Code Review](/docs/en/code-review-setup).

### A repository isn't listed in Add a repository

Search for the repository by name first, because the dialog loads only part of a long list. If the search doesn't find it, check app access: the dialog lists a repository only if the Claude GitHub App can access it. Click **Install GitHub App** and give the app access to the repository. When no repositories are listed, **Install GitHub App** is a button in the dialog. Otherwise, it's at the bottom of the dialog's GitHub organization filter menu.

### No check run appears on the test pull request

In [**Organization settings > Claude Ship**](https://claude.ai/admin-settings/claude-ship#code-review), confirm that the switch under **Review** is on and that the repository is listed under **Repositories**. Also confirm that the Claude GitHub App has access to the repository. Then start the first review, depending on how the repository is set up:

* **Automatic reviews**: if the test pull request is a draft, mark it ready for review.
* **Manual (@claude review)**: comment `@claude review`.
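
These checks can be written as an ordered checklist, which helps when you set up several repositories. The following is a minimal sketch, assuming you read each value from the settings page and the pull request yourself. The `Setup` fields and the `remaining_steps` helper are hypothetical and don't correspond to a Claude API.

```python
from dataclasses import dataclass


@dataclass
class Setup:
    """Hypothetical record of what you see in the settings and on the test pull request."""

    review_switch_on: bool
    repository_listed: bool
    app_has_access: bool
    manual_only: bool  # True when the repository is set to Manual (@claude review)
    pull_request_is_draft: bool


def remaining_steps(setup: Setup) -> list[str]:
    """Hypothetical helper: list what is left to do before the first review can run."""
    steps = []
    if not setup.review_switch_on:
        steps.append("turn on the switch under Review")
    if not setup.repository_listed:
        steps.append("add the repository under Repositories")
    if not setup.app_has_access:
        steps.append("give the Claude GitHub App access to the repository")
    # The trigger depends on the repository's review setting.
    if setup.manual_only:
        steps.append("comment @claude review")
    elif setup.pull_request_is_draft:
        steps.append("mark the draft ready for review")
    return steps


print(remaining_steps(Setup(True, True, True, False, True)))
# ['mark the draft ready for review']
```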

## Related resources

* [Read and request reviews on a pull request](/docs/en/code-review-pull-requests): what the findings and the check run mean, and the comment commands
* [Set up Code Review](/docs/en/code-review-setup): for Owners and Claude Ship admins, turn on Code Review and manage repositories
* [Code Review costs and usage](/docs/en/code-review-costs): the spend limits behind a budget message
* [Customize Code Review](/docs/en/code-review-customize): which copy of `REVIEW.md` a review reads