# Common workflows
Source: https://code.claude.com/docs/en/common-workflows

Step-by-step guides for exploring codebases, fixing bugs, refactoring, testing, and other everyday tasks with Claude Code.

This page collects short recipes for everyday development. For higher-level guidance on prompting and context management, see [Best practices](/docs/en/best-practices).

This page covers:

* [Prompt recipes](#prompt-recipes) for exploring code, fixing bugs, refactoring, testing, PRs, and documentation
* [Resume previous conversations](#resume-previous-conversations) so a task can span multiple sittings
* [Run parallel sessions with worktrees](#run-parallel-sessions-with-worktrees) so concurrent edits don't collide
* [Plan before editing](#plan-before-editing) to review the approach before Claude starts the work
* [Delegate research to subagents](#delegate-research-to-subagents) to keep your main context clean
* [Pipe Claude into scripts](#pipe-claude-into-scripts) for CI and batch processing

## Prompt recipes

These prompt patterns cover everyday tasks like exploring unfamiliar code, debugging, refactoring, writing tests, and creating PRs. Each works on any Claude Code surface; adapt the wording to your project.

### Understand new codebases

For configuring Claude Code in a monorepo or large codebase, see [Monorepos and large repos](/docs/en/large-codebases).

#### Get a quick codebase overview

Suppose you've just joined a new project and need to understand its structure quickly.

**1. Navigate to the project root directory**

```bash theme={null}
cd /path/to/project
```

Replace `/path/to/project` with the path to your project.

**2. Start Claude Code**

```bash theme={null}
claude
```

**3. Ask for a high-level overview**

```text wrap theme={null}
give me an overview of this codebase
```

**4. Dive deeper into specific components**

```text wrap theme={null}
explain the main architecture patterns used here
```

```text wrap theme={null}
what are the key data models?
```

```text wrap theme={null}
how is authentication handled?
```

> [!TIP]
>
> * Start with broad questions, then narrow down to specific areas
> * Ask about coding conventions and patterns used in the project
> * Request a glossary of project-specific terms

#### Find relevant code

Suppose you need to locate the code behind a specific feature.

**1. Ask Claude to find relevant files**

```text wrap theme={null}
find the files that handle user authentication
```

**2. Get context on how components interact**

```text wrap theme={null}
how do these authentication files work together?
```

**3. Understand the execution flow**

```text wrap theme={null}
trace the login process from front-end to database
```

> [!TIP]
>
> * Be specific about what you're looking for
> * Use domain language from the project
> * Install a [code intelligence plugin](/docs/en/plugins/code-intelligence) for your language to give Claude precise "go to definition" and "find references" navigation

***

### Fix bugs efficiently

Suppose you've encountered an error message and need to find and fix its source.

**1. Share the error with Claude**

```text wrap theme={null}
I'm seeing an error when I run npm test
```

**2. Ask for fix recommendations**

```text wrap theme={null}
suggest a few ways to fix the @ts-ignore in user.ts
```

**3. Apply the fix**

```text wrap theme={null}
update user.ts to add the null check you suggested
```

> [!TIP]
>
> * Give Claude the command that reproduces the issue so it can get a stack trace
> * Mention any other steps needed to trigger the error
> * Let Claude know if the error is intermittent or consistent
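
One way to gather the command, its output, and whether the failure is intermittent is to run it a few times first. This is a minimal sketch: `repro_report` is a hypothetical helper, not part of Claude Code, and it assumes the command exits non-zero when it fails.

```bash
# Hypothetical helper: run a command several times and print a bug report.
# Assumes a non-zero exit status means failure.
# Usage: repro_report RUNS COMMAND [ARGS...]
repro_report() {
  local runs="$1" fails=0 i=1 output="" last_failure=""
  shift
  while [ "$i" -le "$runs" ]; do
    # Capture stderr as well, since stack traces often go there.
    if ! output=$("$@" 2>&1); then
      fails=$((fails + 1))
      last_failure="$output"
    fi
    i=$((i + 1))
  done
  printf 'Command: %s\n' "$*"
  printf 'Failed %d of %d runs\n' "$fails" "$runs"
  printf 'Output of the last failing run:\n%s\n' "$last_failure"
}
```

Paste the report into a session, or pipe it: `repro_report 5 npm test | claude -p "find the root cause of this failure"`. A count like 2 of 5 suggests an intermittent failure.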

***

### Refactor code

Suppose you need to update old code to use modern patterns and practices.

For porting an entire codebase to a new language, see [how Anthropic runs large-scale code migrations with Claude Code](https://claude.com/blog/ai-code-migration) on the blog.

**1. Identify legacy code for refactoring**

```text wrap theme={null}
find deprecated API usage in our codebase
```

**2. Get refactoring recommendations**

```text wrap theme={null}
suggest how to refactor utils.js to use modern JavaScript features
```

**3. Apply the changes safely**

```text wrap theme={null}
refactor utils.js to use ES2024 features while maintaining the same behavior
```

**4. Verify the refactoring**

```text wrap theme={null}
run tests for the refactored code
```

> [!TIP]
>
> * Ask Claude to explain the benefits of the modern approach
> * Request that changes maintain backward compatibility when needed
> * Refactor in small, testable increments
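
Small, testable increments can be scripted as one file per step: refactor, test, then commit or roll back. This is a sketch under a few assumptions: `refactor_each` is a hypothetical helper, `npm test` stands in for your test command, you run it from the repository root, and the `acceptEdits` permission mode is acceptable for unattended file edits in your project.

```bash
# Hypothetical helper: refactor one file at a time, keeping only passing changes.
# Assumes `npm test` is the test command and the current directory is the repo root.
refactor_each() {
  local file
  # Refuse to start with uncommitted work, because a rollback would discard it.
  if [ -n "$(git status --porcelain)" ]; then
    echo "commit or stash your changes first" >&2
    return 1
  fi
  for file in "$@"; do
    claude -p "refactor $file to use ES2024 features while maintaining the same behavior" \
      --permission-mode acceptEdits
    if npm test; then
      git commit -am "refactor: modernize $file"
    else
      # Discard edits to tracked files; new untracked files are left in place.
      git restore .
      echo "tests failed, rolled back $file" >&2
    fi
  done
}
```

For example, `refactor_each src/utils.js src/format.js` (hypothetical paths) yields at most one commit per file, so a later regression is easier to trace to a single step.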

***

### Work with tests

Suppose you need to add tests for uncovered code.

**1. Identify untested code**

```text wrap theme={null}
find functions in NotificationsService.swift that are not covered by tests
```

**2. Generate test scaffolding**

```text wrap theme={null}
add tests for the notification service
```

**3. Add meaningful test cases**

```text wrap theme={null}
add test cases for edge conditions in the notification service
```

**4. Run and verify tests**

```text wrap theme={null}
run the new tests and fix any failures
```

Claude examines your existing test files so that generated tests match the style, frameworks, and assertion patterns already in use. When asking for tests, be specific about the behavior you want to verify.

To improve coverage, ask Claude to identify edge cases you might have missed. Claude can analyze your code paths and suggest tests for error conditions, boundary values, and unexpected inputs that are often overlooked.

***

### Create pull requests

Ask Claude to create a pull request directly ("create a pr for my changes"), or guide it step by step:

**1. Summarize your changes**

```text wrap theme={null}
summarize the changes I've made to the authentication module
```

**2. Generate a pull request**

```text wrap theme={null}
create a pr
```

**3. Review and refine**

```text wrap theme={null}
enhance the PR description with more context about the security improvements
```

Claude Code links the session to the PR when Claude creates it with `gh pr create` or `glab mr create`, and when Claude [works on an existing PR](/docs/en/agent-view#pull-request-status). To find the session later, run `claude --from-pr 1234` with your own PR number to open the session picker filtered to sessions linked to that PR. You can also paste the PR URL into the [`/resume` picker](/docs/en/sessions#use-the-session-picker) search.
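
If you're already on the PR's branch, you can look up the number instead of typing it. A minimal sketch, assuming a GitHub repository with the `gh` CLI authenticated; `resume_pr_session` is a hypothetical name.

```bash
# Hypothetical helper: open the session picker for the current branch's PR.
# Assumes GitHub and an authenticated `gh` CLI.
resume_pr_session() {
  local pr
  # With no argument, `gh pr view` uses the PR for the current branch.
  pr=$(gh pr view --json number --jq .number) || return 1
  claude --from-pr "$pr"
}
```

If the lookup fails, for example because the branch has no PR, the helper returns without starting Claude Code.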

> [!TIP]
>
> Review Claude's generated PR before submitting and ask Claude to highlight potential risks or considerations.

***

### Handle documentation

Suppose you need to add or update documentation for your code.

**1. Identify undocumented code**

```text wrap theme={null}
find functions without proper JSDoc comments in the auth module
```

**2. Generate documentation**

```text wrap theme={null}
add JSDoc comments to the undocumented functions in auth.js
```

**3. Review and enhance**

```text wrap theme={null}
improve the generated documentation with more context and examples
```

**4. Verify documentation**

```text wrap theme={null}
check if the documentation follows our project standards
```

> [!TIP]
>
> * Specify the documentation style you want (JSDoc, docstrings, etc.)
> * Ask for examples in the documentation
> * Request documentation for public APIs, interfaces, and complex logic

***

### Work in notes and non-code folders

Claude Code works in any directory. Run it inside a notes vault, a documentation folder, or any collection of markdown files to search, edit, and reorganize content the same way you would code. Claude reads files fresh on each tool call, so it sees edits you make in another application the next time it reads that file.
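
For a one-off question about a folder, you can start Claude Code there without leaving your current directory. A minimal sketch using non-interactive mode (`-p`); `ask_notes` is a hypothetical helper name.

```bash
# Hypothetical helper: ask a one-off question from inside another folder.
# The parentheses run the body in a subshell, so your shell's directory is unchanged.
# Usage: ask_notes FOLDER PROMPT...
ask_notes() (
  cd "$1" || exit 1
  shift
  claude -p "$*"
)
```

For example, `ask_notes ~/notes "list notes that cover the same topic"`, where `~/notes` is a placeholder for your own folder.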

***

### Work with images

Suppose you want Claude's help analyzing an image, such as a screenshot, diagram, or design mockup.

**1. Add an image to the conversation**

You can use any of these methods:

1. Drag and drop an image into the Claude Code window
2. Copy an image and paste it into the CLI with `Ctrl+V`, or with [`Alt+V` on Windows and WSL](/docs/en/interactive-mode#general-controls)
3. Provide an image path to Claude, for example "Analyze this image: /path/to/your/image.png"

**2. Ask Claude to analyze the image**

```text wrap theme={null}
What does this image show?
```

```text wrap theme={null}
Describe the UI elements in this screenshot
```

```text wrap theme={null}
Are there any problematic elements in this diagram?
```

**3. Use images for context**

```text wrap theme={null}
Here's a screenshot of the error. What's causing it?
```

```text wrap theme={null}
This is our current database schema. How should we modify it for the new feature?
```

**4. Get code suggestions from visual content**

```text wrap theme={null}
Generate CSS to match this design mockup
```

```text wrap theme={null}
What HTML structure would recreate this component?
```

> [!TIP]
>
> * Use images when text descriptions would be unclear or cumbersome
> * Include screenshots of errors, UI designs, or diagrams for better context
> * You can work with multiple images in a conversation
> * Image analysis works with diagrams, screenshots, mockups, and more
> * When Claude references images (for example, `[Image #1]`), `Cmd+Click` (Mac) or `Ctrl+Click` (Windows/Linux) the link to open the image in your default viewer

***

### Reference files and directories

Use `@` to include files or directories without waiting for Claude to read them.

**1. Reference a single file**

```text wrap theme={null}
Explain the logic in @src/utils/auth.js
```

Claude Code includes the file's content in the conversation when it fits within the [Read tool](/docs/en/tools-reference#read-tool-behavior)'s token limit (25,000 tokens by default). Text files larger than 256KB aren't included.

**2. Reference a directory**

```text wrap theme={null}
What's the structure of @src/components?
```

**3. Reference MCP resources**

```text wrap theme={null}
Show me the data from @github:repos/owner/repo/issues
```

This pulls the resource from a connected MCP server, here one named `github`. See [MCP resources](/docs/en/mcp#use-mcp-resources) for details.

> [!TIP]
>
> * File paths can be relative or absolute
> * Type `@` to open a suggestion menu and press Tab to complete the path
> * `@` file references also add any `CLAUDE.md` in the file's directory and parent directories to context
> * Directory references show file listings, not contents
> * You can reference multiple files in a single message (for example, "@file1.js and @file2.js")
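
The two limits on single-file references can be estimated before you send a message. This is a rough sketch: `check_mention` is a hypothetical helper, it assumes 256KB means 262,144 bytes, and it swaps in a crude estimate of 2.5 characters per token, counting each byte as one character, for a real tokenizer.

```bash
# Hypothetical helper: estimate whether an @ reference will include a text file.
check_mention() {
  local bytes tokens
  if [ ! -f "$1" ]; then
    echo "not a file: $1" >&2
    return 1
  fi
  bytes=$(($(wc -c < "$1")))
  # About 2.5 characters per token on the current tokenizer; the real count depends on the content.
  tokens=$((bytes * 2 / 5))
  # Assumption: 256KB is 256 * 1024 bytes.
  if [ "$bytes" -gt $((256 * 1024)) ]; then
    echo "over 256KB"
  elif [ "$tokens" -gt 25000 ]; then
    echo "may exceed the default token limit"
  else
    echo "likely fits"
  fi
}
```

Under this estimate, the token limit is reached at roughly 62,500 bytes, well before the 256KB cutoff.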

To stop `@` references from including file contents and directory listings, set [`CLAUDE_CODE_DISABLE_FILE_MENTIONS`](/docs/en/env-vars#variables) to `1`. Set it in your shell or in the [`env` block](/docs/en/env-vars#set-variables-in-settings-files) of user settings or [managed settings](/docs/en/managed-settings); Claude Code ignores it in project and local settings. Claude then receives the paths you referenced, with a note to read them using its file tools. The variable requires Claude Code v2.1.299 or later.
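
Both placements of the variable can be sketched as follows. The function names are hypothetical, and the JSON is a fragment to merge into your existing user settings (assumed here to be `~/.claude/settings.json`) rather than a complete file.

```bash
# Hypothetical wrapper: set the variable in the environment of this launch.
claude_no_mentions() {
  CLAUDE_CODE_DISABLE_FILE_MENTIONS=1 claude "$@"
}

# Hypothetical helper: print the env block to merge into user settings by hand.
print_env_fragment() {
  cat <<'EOF'
{
  "env": {
    "CLAUDE_CODE_DISABLE_FILE_MENTIONS": "1"
  }
}
EOF
}
```

The wrapper suits trying the behavior once; the settings entry makes it persist across sessions.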

Your [`PreToolUse` hooks](/docs/en/hooks#pretooluse) don't run when Claude Code includes a file you reference with `@`, because it makes no tool call. If you rely on those hooks to control what Claude reads, block specific paths or stop `@` references from including files:

* **Block specific paths**: add a [`Read` deny rule](/docs/en/permissions#read-and-edit) for them. Claude Code doesn't include a file that the rule matches.
* **Stop `@` references from including files**: set `CLAUDE_CODE_DISABLE_FILE_MENTIONS=1`, which stops `@` file and directory references in your messages from including content, even for paths your hooks don't check. Your matching hooks then run before Claude opens a referenced path with a tool such as `Read`.
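
A `Read` deny rule for specific paths might look like this. It's a sketch: `write_deny_rules` is a hypothetical helper, `.env` and `secrets/` are placeholder paths, and it assumes project settings live in `.claude/settings.json`. Check the permissions reference for the exact path pattern syntax.

```bash
# Hypothetical helper: create a settings file with Read deny rules.
# `.env` and `secrets/` are placeholders for the paths you want to block.
write_deny_rules() {
  local target="${1:-.claude/settings.json}"
  # Never overwrite existing settings; merge the rules by hand instead.
  if [ -e "$target" ]; then
    echo "$target already exists; merge the rules by hand" >&2
    return 1
  fi
  mkdir -p "$(dirname "$target")"
  cat > "$target" <<'EOF'
{
  "permissions": {
    "deny": ["Read(./.env)", "Read(./secrets/**)"]
  }
}
EOF
}
```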

***

### Run Claude on a schedule

Suppose you want Claude to handle a task automatically on a recurring basis, like reviewing open PRs every morning, auditing dependencies weekly, or checking for CI failures overnight.

Pick a scheduling option based on where you want the task to run:

| Option | Where it runs | Best for |
| :- | :- | :- |
| [Cloud scheduled tasks](/docs/en/routines) | Cloud, Anthropic-managed by default | Tasks that should run even when your computer is off. Can also trigger on API calls or GitHub events in addition to a schedule. Configure at [claude.ai/code/routines](https://claude.ai/code/routines). |
| [Desktop scheduled tasks](/docs/en/desktop-scheduled-tasks) | Your machine, via the desktop app | Tasks that need direct access to local files, tools, or uncommitted changes. |
| [GitHub Actions](/docs/en/github-actions) | Your CI pipeline | Tasks tied to repo events like opened PRs, or cron schedules that should live alongside your workflow config. |
| [`/loop`](/docs/en/scheduled-tasks) | The current CLI session | Quick polling while a session is open. |

> [!TIP]
>
> When writing prompts for scheduled tasks, be explicit about what success looks like and what to do with results. The task runs autonomously, so it can't ask clarifying questions. For example: "Review open PRs labeled `needs-review`, leave inline comments on any issues, and post a summary in the `#eng-reviews` Slack channel."
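
One way to keep such a prompt explicit is to state the task, the success condition, the destination for results, and the empty case on separate lines. This sketch expands the PR review example; `scheduled_review_prompt`, the line labels, and the empty-case instruction are illustrative assumptions, not a required format.

```bash
# Hypothetical helper: print a self-contained prompt for a scheduled PR review.
# Usage: scheduled_review_prompt LABEL CHANNEL
scheduled_review_prompt() {
  local label="$1" channel="$2"
  printf '%s\n' \
    "Task: review open PRs labeled $label." \
    "Success: every matching PR is reviewed, with inline comments on any issues." \
    "Results: post a summary in the $channel Slack channel." \
    "If no PRs match, post a one-line note saying so and stop."
}
```

Run `scheduled_review_prompt needs-review '#eng-reviews'` and paste the output into whichever scheduling option you picked.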

***

### Ask Claude about its capabilities

Claude can answer questions about its own features and limitations. To get an answer from the current documentation, ask it to check the Claude Code docs.

#### Example questions

```text wrap theme={null}
check the Claude Code docs: can Claude Code create pull requests?
```

```text wrap theme={null}
how does Claude Code handle permissions?
```

```text wrap theme={null}
what skills are available?
```

```text wrap theme={null}
how do I use MCP with Claude Code?
```

```text wrap theme={null}
how do I configure Claude Code for Amazon Bedrock?
```

```text wrap theme={null}
what are the limitations of Claude Code?
```

> [!NOTE]
>
> Run `/powerup` in the terminal for interactive lessons with animated demos.

> [!TIP]
>
> * Ask specific questions to get detailed answers
> * Claude can explain complex features like MCP integration, enterprise configurations, and advanced workflows

***

## Resume previous conversations

When a task spans multiple sittings, pick up where you left off instead of re-explaining context. Claude Code saves every conversation locally.

```bash theme={null}
claude --continue
```

This resumes the most recent session in the current directory; if there isn't one yet, it prints `No conversation found to continue` and exits. Use `claude --resume` to choose from a list, or `/resume` from inside a running session. See [Manage sessions](/docs/en/sessions) for naming, branching, and the full picker reference.

## Run parallel sessions with worktrees

Work on a feature in one terminal while Claude fixes a bug in another, without the edits colliding. Each [git worktree](https://git-scm.com/docs/git-worktree) is a separate checkout on its own branch, created from an existing commit, so the repository needs at least one commit first.

```bash theme={null}
claude --worktree feature-auth
```

Run the same command with a different name in a second terminal to start an isolated parallel session. See [Worktrees](/docs/en/worktrees) for cleanup, `.worktreeinclude`, and non-git VCS support. To monitor parallel sessions from one screen instead of separate terminals, see [background agents](/docs/en/agent-view).
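
The one-commit requirement can be checked before launching. A minimal sketch for git repositories; `start_worktree` is a hypothetical helper name.

```bash
# Hypothetical helper: start a worktree session only if the repo has a commit.
start_worktree() {
  # HEAD fails to resolve in a repo with no commits, or outside a repo.
  if ! git rev-parse --verify --quiet HEAD > /dev/null 2>&1; then
    echo "no commit found; create one before using worktrees" >&2
    return 1
  fi
  claude --worktree "$1"
}
```

For example, run `start_worktree feature-auth` in one terminal and `start_worktree fix-login` (a hypothetical name) in another.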

## Plan before editing

For changes you want to review first, switch to plan mode. Claude reads files and proposes a plan before starting the work. The status bar shows `⏸ plan mode on` while plan mode is active.

```bash theme={null}
claude --permission-mode plan
```

See [Plan mode](/docs/en/permission-modes#analyze-before-you-edit-with-plan-mode) for the approval flow and editing the plan in your text editor.
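
If you already know the task, you can pass it as the session's initial prompt so planning starts right away. A minimal sketch; `plan_task` is a hypothetical wrapper name.

```bash
# Hypothetical wrapper: open an interactive plan-mode session with a first prompt.
plan_task() {
  if [ "$#" -eq 0 ]; then
    echo "usage: plan_task DESCRIPTION..." >&2
    return 1
  fi
  # "$*" joins the arguments into a single prompt string.
  claude --permission-mode plan "$*"
}
```

For example, `plan_task refactor utils.js to use ES2024 features`.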

## Delegate research to subagents

Exploring a large codebase fills your context with file reads. Delegate the exploration so only the findings come back.

```text wrap theme={null}
use a subagent to investigate how our auth system handles token refresh
```

The subagent reads files in its own context window and reports a summary. See [Subagents](/docs/en/sub-agents) for defining custom agents with their own tools and prompts.

## Pipe Claude into scripts

Run Claude non-interactively for CI, pre-commit hooks, or batch processing. With `-p`, Claude Code reads any piped input, prints its response, and exits.

```bash theme={null}
git log --oneline -20 | claude -p "summarize these recent commits"
```

See [Non-interactive mode](/docs/en/headless) for output formats, permission flags, and fan-out patterns.
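
A pre-commit check can use the same pipe and turn the response into an exit status. This is a sketch: `review_staged`, the prompt wording, and the PASS/FAIL convention are assumptions, and a model review complements a dedicated secret scanner rather than replacing it.

```bash
# Hypothetical pre-commit check: succeed only if Claude's first line is PASS.
# The PASS/FAIL convention comes from the prompt, not from Claude Code.
review_staged() {
  local diff verdict
  diff=$(git diff --cached)
  # Nothing staged, so there is nothing to review.
  [ -n "$diff" ] || return 0
  verdict=$(printf '%s\n' "$diff" | claude -p "Check this staged diff for hardcoded secrets. Reply with only PASS or FAIL on the first line, then explain.") || return 1
  printf '%s\n' "$verdict"
  # The function's exit status is the result of this comparison.
  [ "$(printf '%s\n' "$verdict" | head -n 1)" = "PASS" ]
}
```

To use it as a hook, put the function in an executable `.git/hooks/pre-commit` bash script and call `review_staged` on the last line. The check fails closed: an error from `claude` or an unexpected first line blocks the commit.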

## Next steps

* [Best practices](/docs/en/best-practices): patterns for getting the most out of Claude Code
* [Manage sessions](/docs/en/sessions): resume, name, and branch conversations
* [Worktrees](/docs/en/worktrees): run isolated parallel sessions
* [Extend Claude Code](/docs/en/features-overview): add skills, hooks, MCP, subagents, and plugins