# Let Claude use your computer from the CLI
Source: https://code.claude.com/docs/en/computer-use

Enable computer use in the Claude Code CLI so Claude can open apps, click, type, and see your screen on macOS.

> [!NOTE]
>
> In the CLI, computer use requires macOS 14 or later and an interactive session. Computer use is available for Pro, Max, and Ultra plans, and in public beta for Team and Enterprise plans. On Team and Enterprise, you need Claude Code v2.1.336 or later, and an Owner must turn on computer use for your organization.

Computer use lets Claude open apps, control your screen, and work on your machine the way you would. From the CLI, Claude can compile a Swift app, launch it, click through every button, and screenshot the result, all in the same conversation where it wrote the code.

This page covers how computer use works in the CLI. For the Desktop app on macOS or Windows, see [computer use in Desktop](/docs/en/desktop#let-claude-use-your-computer).

## What you can do with computer use

Computer use handles tasks that require a GUI: anything you'd normally have to leave the terminal and do by hand.

* **Build and validate native apps**: ask Claude to build a macOS menu bar app. Claude writes the Swift, compiles it, launches it, and clicks through every control to verify it works before you ever open it.
* **Run end-to-end UI tests**: point Claude at a local Electron app and say "test the onboarding flow." Claude opens the app, clicks through signup, and screenshots each step. You don't need a Playwright config or a test harness.
* **Debug visual and layout issues**: tell Claude "the modal is clipping on small windows." Claude resizes the window, reproduces the bug, screenshots it, patches the CSS, and verifies the fix. Claude sees what you see.
* **Drive GUI-only tools**: interact with design tools, hardware control panels, the iOS Simulator, or proprietary apps that have no CLI or API.

## When computer use applies

Claude has several ways to interact with an app or service. Computer use is the broadest and slowest, so Claude tries the most precise tool first:

* If you have an [MCP server](/docs/en/mcp) for the service, Claude uses that.
* If the task is a shell command, Claude uses Bash.
* If the task is browser work and you have [Claude in Chrome](/docs/en/chrome) set up, Claude uses that.
* If none of those apply, Claude uses computer use.

Screen control is reserved for things nothing else can reach: native apps, simulators such as the iOS Simulator, and tools without an API.
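
The selection order above can be sketched as a chain of checks where the first match wins. This is a minimal illustration, not Claude Code's implementation: the `pick_tool` function, its parameters, and its return values are hypothetical.

```python
def pick_tool(has_mcp_server: bool, is_shell_task: bool,
              is_browser_task: bool, chrome_set_up: bool) -> str:
    """Hypothetical helper: return the most precise tool that fits the task."""
    if has_mcp_server:
        return "mcp"
    if is_shell_task:
        return "bash"
    # Browser work goes to Chrome only when Claude in Chrome is set up.
    if is_browser_task and chrome_set_up:
        return "chrome"
    # Broadest and slowest option, reached only when nothing above matched.
    return "computer-use"


# A native app with no MCP server, shell command, or browser route.
print(pick_tool(False, False, False, False))  # computer-use
```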

## Enable computer use

Computer use is available as a built-in MCP server called `computer-use`. It's off until you enable it.

If Claude Code asks **Turn on computer use?** during a task, choose one of these answers:

* **Turn on**: allows computer use in all your projects except any where you've disabled it in `/mcp`. Then follow the **Grant macOS permissions** step below.
* **Not now**: leaves computer use off. Claude Code can ask again later.
* **Turn off**: Claude Code doesn't ask again in any project until you enable computer use in `/mcp`.
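
The three answers differ in two things: whether computer use becomes allowed, and whether the question can come back. The sketch below models that difference. The class, its fields, and the project names are hypothetical and don't reflect how Claude Code stores these settings.

```python
from dataclasses import dataclass, field


@dataclass
class ComputerUseChoice:
    """Hypothetical model of the 'Turn on computer use?' answers."""
    turned_on: bool = False
    stop_asking: bool = False
    # Projects where the server was disabled in /mcp.
    disabled_projects: set = field(default_factory=set)

    def answer(self, choice: str) -> None:
        if choice == "Turn on":
            self.turned_on = True
        elif choice == "Turn off":
            self.stop_asking = True
        # "Not now" changes nothing, so the question can come back.

    def allowed_in(self, project: str) -> bool:
        # A per-project disable overrides the all-projects answer.
        return self.turned_on and project not in self.disabled_projects


choice = ComputerUseChoice(disabled_projects={"billing"})  # hypothetical project
choice.answer("Turn on")
print(choice.allowed_in("website"))  # True
print(choice.allowed_in("billing"))  # False
```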

To turn it on yourself, follow these steps in any project where `/mcp` shows `computer-use` as disabled:

**1. Open the MCP menu**

In an interactive Claude Code session, run:

```text theme={null}
/mcp
```

**2. Enable the server**

Select `computer-use` in the server list and choose **Enable**. If Claude Code asks **Turn on computer use?**, choose **Turn on**.

**3. Grant macOS permissions**

The first time Claude tries to use your computer, you'll see a prompt to grant two macOS permissions:

* **Accessibility**: lets Claude click, type, and scroll. On macOS 27.0 to 27.2, look for **Device Control and Data Access** in System Settings instead.
* **Screen Recording**: lets Claude see what's on your screen.

To grant Accessibility on macOS 27.3 or later, open **System Settings > Privacy & Security > System & App Protection Override**, click **+**, and add your terminal app. Then click **Override System Protections**, which lets your terminal app control your whole Mac.

Don't click **Choose Apps**: with that option, Claude can't click or type reliably. If you already clicked it, remove your terminal app from **System & App Protection Override** and add it again with **+**.

The prompt includes links to open the relevant System Settings pane. Grant both permissions, then select **Try again** in the prompt. macOS may require you to restart Claude Code after granting Screen Recording.
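
Because the place to grant Accessibility depends on your macOS version, the version ranges above can be summarized as a lookup. This is a minimal sketch: the `accessibility_setting` helper is hypothetical, and it assumes versions before 27.0 list the permission as **Accessibility**.

```python
def accessibility_setting(macos_version: str) -> str:
    """Hypothetical helper: name to look for in System Settings."""
    parts = macos_version.split(".")
    # Compare (major, minor) only, so 27.2.1 falls in the 27.0 to 27.2 range.
    version = (int(parts[0]), int(parts[1]) if len(parts) > 1 else 0)
    if version >= (27, 3):
        return "System & App Protection Override"
    if version >= (27, 0):
        return "Device Control and Data Access"
    # Assumption: earlier versions use the name "Accessibility".
    return "Accessibility"


print(accessibility_setting("27.1"))  # Device Control and Data Access
```

To check which macOS version you're on, run `sw_vers -productVersion` in your terminal.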

After setup, ask Claude to do something that needs the GUI:

```text theme={null}
Build the app target, launch it, and click through each tab to make
sure nothing crashes. Screenshot any error states you find.
```

## Approve apps per session

Enabling the `computer-use` server doesn't grant Claude access to every app on your machine. The first time Claude needs a specific app in a session, a prompt appears in your terminal showing:

* Which apps Claude wants to control
* Any extra permissions requested, such as clipboard access
* How many other apps will be hidden, if Claude will take [full control](#background-and-full-control) of your screen

Choose **Allow for this session** or **Deny**.

Apps with broad reach show an extra warning in the prompt so you know what approving them grants:

| Warning | Applies to |
| :- | :- |
| Can run commands on your computer | Terminal, iTerm, VS Code, Warp, and other terminals and IDEs |
| Can open, change, or delete any file, and run apps and scripts | Finder |
| Can change system settings | System Settings |

Approve Finder to let Claude click the desktop, the Dock, or a Finder window.

Claude's level of control also varies by app category: view only for browsers and trading platforms, click only for terminals and IDEs, and full access for most other apps. See [app permissions in Desktop](/docs/en/desktop#app-permissions) for what each level lets Claude do.
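
Session approval and app category combine to decide what Claude can do in an app. The sketch below shows one way to express that rule. The category keys and the `access_level` function are hypothetical, and treating every unlisted category as full access is a simplification of "most other apps."

```python
# Hypothetical category keys mapped to the levels described above.
ACCESS_BY_CATEGORY = {
    "browser": "view only",
    "trading": "view only",
    "terminal": "click only",
    "ide": "click only",
}


def access_level(category: str, approved_this_session: bool) -> str:
    """Hypothetical helper: approval gates access, category sets the level."""
    if not approved_this_session:
        return "no access"
    # Simplification: the default stands in for "most other apps".
    return ACCESS_BY_CATEGORY.get(category, "full access")


print(access_level("terminal", approved_this_session=True))  # click only
```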

## How Claude works on your screen

These behaviors determine what Claude does on your screen and how you can intervene.

### Background and full control

On macOS 15 or later with Claude Code v2.1.340 or later, you can keep using your Mac while Claude works in the background. Otherwise, Claude takes full control of your screen while it works.

If Claude is working in the background and needs your whole screen, it asks to take full control unless your earlier approval still applies. To let Claude take full control without asking, run `/config` and change the **How Claude uses the apps you allow** setting to **Full control**.
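
The version requirements and the prompt rule above can be sketched as two small checks. The function and parameter names are hypothetical, and the sketch assumes plain dotted version strings such as `15.1` or `v2.1.340`.

```python
def parse_version(text: str) -> tuple:
    """Turn 'v2.1.340' into (2, 1, 340). Assumes numeric dotted parts."""
    return tuple(int(part) for part in text.lstrip("v").split("."))


def background_available(macos: str, claude_code: str) -> bool:
    """Hypothetical check: both minimum versions must be met."""
    return (parse_version(macos) >= (15,)
            and parse_version(claude_code) >= (2, 1, 340))


def asks_for_full_control(approval_still_applies: bool,
                          config_is_full_control: bool) -> bool:
    """Hypothetical check for a background task that needs the whole screen."""
    return not (approval_still_applies or config_is_full_control)


print(background_available("15.1", "v2.1.340"))  # True
print(background_available("14.7", "v2.1.340"))  # False
```

The sketch compares tuples of integers because a plain string comparison would rank `2.1.99` above `2.1.340`.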

### One session at a time

Only one session at a time can use your computer. A session takes a lock at its first computer use action and releases it when the session exits, not when the task finishes. A second session's computer use fails with an error naming the session that holds the lock. Exit that session first.

### Apps are hidden when Claude has full control of your screen

When Claude has full control of your screen, other visible apps are hidden so Claude interacts only with the approved apps. Your terminal window stays visible so you can watch the session, but it's excluded from screenshots.

When Claude finishes the turn, hidden apps are restored automatically.

### Screenshots are downscaled automatically

Claude Code downscales large screenshots before sending them to the model. If on-screen text or controls are too small for Claude to read after downscaling, increase their size in the app.
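
Downscaling shrinks text by the same factor as the whole image, which is why small text can become unreadable. The sketch below shows the arithmetic. The scale factor, the screen size, and the text height are sample values, not Claude Code's actual values.

```python
# Sample numbers: a 3000x2000 capture downscaled to half size.
scale = 0.5
sent_size = (round(3000 * scale), round(2000 * scale))
text_height = 20 * scale  # 20-pixel text shrinks by the same factor

print(sent_size)    # (1500, 1000)
print(text_height)  # 10.0
```

With these numbers, doubling the text size in the app restores the original 20-pixel height in the image Claude receives.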

### Stop at any time

To stop Claude, press `Esc` in the terminal. When Claude has [full control](#background-and-full-control) of your screen, you can also press `Esc` in an approved app. If Claude keeps working, press `Ctrl+C` in the terminal.

## Safety and the trust boundary

> [!WARNING]
>
> Unlike the [sandboxed Bash tool](/docs/en/sandboxing), computer use runs on your actual desktop with access to the apps you approve. Claude checks each action and flags potential prompt injection from on-screen content, but the trust boundary is different. See the [computer use safety guide](https://support.claude.com/en/articles/14128542) for best practices.

The built-in guardrails reduce risk without requiring configuration:

* **Per-app approval**: Claude can only control apps you've approved in the current session.
* **Sentinel warnings**: apps that grant shell, filesystem, or system settings access are flagged before you approve.
* **Terminal excluded from screenshots**: Claude never sees your terminal window, so on-screen prompts in your session can't feed back into the model.
* **Escape**: press `Esc` in the terminal to [stop Claude](#stop-at-any-time).
* **Lock file**: only one session can control your machine at a time.

## Example workflows

These examples show common ways to combine computer use with coding tasks.

### Validate a native build

After making changes to a macOS or iOS app, have Claude compile and verify in one pass:

```text theme={null}
Build the MenuBarStats target, launch it, open the preferences window,
and verify the interval slider updates the label. Screenshot the
preferences window when you're done.
```

Claude runs `xcodebuild`, launches the app, interacts with the UI, and reports what it finds.

### Reproduce a layout bug

When a visual bug appears only at certain window sizes, let Claude find it:

```text theme={null}
The settings modal clips its footer on narrow windows. Resize the app
window down until you can reproduce it, screenshot the clipped state,
then check the CSS for the modal container.
```

Claude resizes the window, captures the broken state, and reads the relevant stylesheets.

### Test a simulator flow

Drive the iOS Simulator without writing XCTest:

```text theme={null}
Open the iOS Simulator, launch the app, tap through the onboarding
screens, and tell me if any screen takes more than a second to load.
```

If you send this prompt in the Desktop app, Claude opens the [iOS Simulator pane](/docs/en/desktop-ios-simulator).

## Differences from the Desktop app

This table compares computer use in the Desktop app and the CLI:

| Feature | Desktop | CLI |
| :- | :- | :- |
| Platforms | macOS and Windows | macOS only |
| Enable | Toggle in [Settings](/docs/en/desktop#enable-computer-use) | Enable `computer-use` in `/mcp` |
| Your denied apps | Set under **Denied apps** in [Settings](/docs/en/desktop#app-permissions) | Uses the Desktop app's list. Requires Claude Code v2.1.339 or later. |
| Auto-unhide hidden apps | Optional toggle | Always on |

## Troubleshooting

### "Computer use is in use by another Claude session"

Another Claude Code session holds the lock and keeps it until that session exits. Exit that session. If it crashed, the lock is released automatically once Claude detects that its process is no longer running.

### macOS permissions prompt keeps reappearing

macOS may require you to restart Claude Code after you grant Screen Recording. Quit Claude Code completely and start a new session.

If the prompt persists, open **System Settings > Privacy & Security > Screen Recording** and confirm your terminal app is listed and enabled.

### `computer-use` doesn't appear in `/mcp`

If `/mcp` doesn't list the `computer-use` server, check that [feature-flag fetching](/docs/en/env-vars#features-that-need-feature-flag-fetching) is on and that each of these is true:

* You're on macOS 14 or later. On Windows, use [computer use in Desktop](/docs/en/desktop#let-claude-use-your-computer) instead.
* Your plan [includes computer use](/docs/en/feature-availability#availability-by-subscription-plan). Run `/status` to confirm your subscription.
* You're authenticated through claude.ai. Computer use isn't available with third-party providers such as Amazon Bedrock, Google Cloud's Agent Platform, or Microsoft Foundry.
* You're in an interactive session. Computer use isn't available in non-interactive mode with the `-p` flag.
* On Team or Enterprise, you've updated to Claude Code v2.1.336 or later. Run `claude --version` to check, and [update Claude Code](/docs/en/setup#update-claude-code) if it's older.
* On Team or Enterprise, an Owner has turned on computer use for your organization. Ask an Owner to confirm that you have access, then start a new session. If `computer-use` is still missing, start another session.
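
Every condition in this checklist must hold, and the last two apply only to Team and Enterprise. The sketch below collects the failing conditions in one pass. The `Setup` class, its fields, and the returned labels are hypothetical: you'd fill in the values yourself from `/status` and `claude --version`.

```python
from dataclasses import dataclass

# Plans named in the note at the top of this page.
ELIGIBLE_PLANS = {"Pro", "Max", "Ultra", "Team", "Enterprise"}


@dataclass
class Setup:
    """Hypothetical description of your environment."""
    feature_flags_on: bool
    macos_major: int  # assumption: use 0 when you're not on macOS
    plan: str
    claude_ai_auth: bool
    interactive: bool
    version: tuple  # for example (2, 1, 336)
    owner_enabled: bool


def missing_requirements(setup: Setup) -> list:
    """Return a label for each condition that isn't met."""
    checks = [
        ("feature-flag fetching", setup.feature_flags_on),
        ("macOS 14 or later", setup.macos_major >= 14),
        ("eligible plan", setup.plan in ELIGIBLE_PLANS),
        ("claude.ai authentication", setup.claude_ai_auth),
        ("interactive session", setup.interactive),
    ]
    # These two conditions apply only to Team and Enterprise plans.
    if setup.plan in {"Team", "Enterprise"}:
        checks.append(("v2.1.336 or later", setup.version >= (2, 1, 336)))
        checks.append(("Owner turned it on", setup.owner_enabled))
    return [label for label, passed in checks if not passed]


team = Setup(True, 15, "Team", True, True, (2, 1, 300), True)
print(missing_requirements(team))  # ['v2.1.336 or later']
```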

## See also

* [Computer use in Desktop](/docs/en/desktop#let-claude-use-your-computer): the same capability with a graphical settings page
* [Claude in Chrome](/docs/en/chrome): browser automation for web-based tasks
* [MCP](/docs/en/mcp): connect Claude to structured tools and APIs
* [Sandboxing](/docs/en/sandboxing): how Claude's Bash tool isolates filesystem and network access
* [Computer use safety guide](https://support.claude.com/en/articles/14128542): best practices for safe computer use