# Explore the context window
Source: https://code.claude.com/docs/en/context-window

An interactive simulation of how Claude Code's context window fills during a session. See what loads automatically, what each file read costs, and when rules and hooks fire.

Claude Code's context window holds everything Claude knows about your session: your instructions, the files it reads, its own responses, and content that never appears in your terminal. The interactive timeline plays a full session from startup to compaction. It shows what loads before you type, what each file read, rule, and hook adds as Claude works, and how a subagent keeps large reads out of your context. See [the written breakdown](#what-the-timeline-shows) for the same content as a list.

## What the timeline shows

* **Before you type anything**: CLAUDE.md, auto memory, MCP tool names, and skill descriptions all load into context. [AGENTS.md files](/docs/en/memory#agents-md) can load in place of CLAUDE.md. Your own setup may add more here, like an [output style](/docs/en/output-styles) or text from [`--append-system-prompt`](/docs/en/cli-reference#system-prompt-flags).
* **As Claude works**: each file read adds to context, [path-scoped rules](/docs/en/memory#path-specific-rules) load automatically alongside matching files, and a [PostToolUse hook](/docs/en/hooks-guide) fires after each edit.
* **The follow-up prompt**: a [subagent](/docs/en/sub-agents) handles the research in its own separate context window, so the large file reads stay out of yours. Only the summary and a small metadata trailer come back.
* **At the end of the session**: you run `/compact`, which replaces the conversation with a structured summary. Most startup content reloads automatically. See [what survives compaction](#what-survives-compaction) for what reloads and what gets summarized.
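
The PostToolUse hook in the example session runs Prettier after each edit. This minimal sketch builds a settings entry for a hook like that one. The JSON shape, the `Edit|Write` matcher, the `tool_input.file_path` field, and the `jq` plus `npx prettier` command follow the [hooks guide](/docs/en/hooks-guide).

```python
import json

# Shape of a hooks entry in a settings file, as in the hooks guide.
settings = {
    "hooks": {
        "PostToolUse": [
            {
                # Matcher: fire only after the file-editing tools.
                "matcher": "Edit|Write",
                "hooks": [
                    {
                        "type": "command",
                        # jq pulls out the edited file's path and the
                        # command passes it to Prettier.
                        "command": "f=$(jq -r '.tool_input.file_path') && npx prettier --write --ignore-unknown \"$f\"",
                    }
                ],
            }
        ]
    }
}

print(json.dumps(settings, indent=2))
```

Because the hook fires after every matching edit, any output it passes back to Claude adds to context each time, so keep that output short.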

> **Token counts for each step**
>
> Compare how many tokens each step adds in the timeline's example session. The counts are illustrative and vary with your CLAUDE.md size, MCP servers, and file lengths. For real numbers, [check your own session](#check-your-own-session).
>
> | Phase | What enters context | Example tokens |
> | :- | :- | -: |
> | Before you type | System prompt | 4,200 |
> | Before you type | Auto memory (`MEMORY.md`) | 680 |
> | Before you type | Environment info | 280 |
> | Before you type | MCP tool names | 120 |
> | Before you type | Skill descriptions | 450 |
> | Before you type | `~/.claude/CLAUDE.md` | 320 |
> | Before you type | Project CLAUDE.md | 1,800 |
> | First prompt | Your prompt | 45 |
> | As Claude works | Read `src/api/auth.ts` | 2,400 |
> | As Claude works | Read `src/lib/tokens.ts` | 1,100 |
> | As Claude works | Rule `api-conventions.md` | 380 |
> | As Claude works | Read `middleware.ts` | 1,800 |
> | As Claude works | Read `auth.test.ts` | 1,600 |
> | As Claude works | Rule `testing.md` | 290 |
> | As Claude works | Search for `refreshToken` | 600 |
> | As Claude works | Claude's analysis | 800 |
> | As Claude works | Edit `auth.ts` | 400 |
> | As Claude works | Prettier hook output | 120 |
> | As Claude works | Edit `auth.test.ts` | 600 |
> | As Claude works | Prettier hook output | 100 |
> | As Claude works | `npm test` output | 1,200 |
> | As Claude works | Claude's summary of its changes | 400 |
> | Follow-up prompt | Your follow-up prompt | 40 |
> | Follow-up prompt | Claude's call to the subagent | 80 |
> | Follow-up prompt | Subagent's summary | 420 |
> | Follow-up prompt | Claude's response | 1,200 |
> | End of the session | `!git status` and its output | 180 |
> | End of the session | `/commit-push` skill body | 620 |
>
> Before `/compact`, 22,225 tokens are in use. The subagent uses another 9,890 tokens in its own context window.
>
> After `/compact`, 10,195 tokens are in use: the "Before you type" rows, a 1,725-token conversation summary, and the `/commit-push` skill body.
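
The before and after totals follow directly from the table rows. This short tally reproduces them; the numbers come from the example session, and only the variable names are new.

```python
# Example token counts from the table, grouped by phase.
phases = {
    "Before you type": [4200, 680, 280, 120, 450, 320, 1800],
    "First prompt": [45],
    "As Claude works": [2400, 1100, 380, 1800, 1600, 290, 600,
                        800, 400, 120, 600, 100, 1200, 400],
    "Follow-up prompt": [40, 80, 420, 1200],
    "End of the session": [180, 620],
}
SUMMARY_TOKENS = 1725    # conversation summary written by /compact
SKILL_BODY_TOKENS = 620  # /commit-push skill body, added back afterward

subtotals = {phase: sum(rows) for phase, rows in phases.items()}

# Before /compact, every row is in context.
before = sum(subtotals.values())
# After /compact, only startup content, the summary, and the skill body remain.
after = subtotals["Before you type"] + SUMMARY_TOKENS + SKILL_BODY_TOKENS

print(before)          # 22225
print(after)           # 10195
print(before - after)  # 12030
```

In this example the "As Claude works" rows add up to 11,790 tokens, more than half of the total, so that phase accounts for most of what compaction frees.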

## What survives compaction

When a long session compacts, Claude Code summarizes the conversation history so it fits in the context window. What happens to other content depends on the mechanism that loaded it:

| Mechanism | After compaction |
| :- | :- |
| System prompt and output style | Both still apply |
| Project-root CLAUDE.md and unscoped rules | Reloaded from disk |
| Auto memory | Reloaded from disk |
| Skill descriptions | Rebuilt from your current [skills](/docs/en/skills) and reloaded. Requires Claude Code v2.1.304 or later |
| [Git status snapshot](/docs/en/settings-reference#includegitinstructions) | If the session started with one, Claude Code reads a fresh one from your repository |
| The plan Claude wrote in [plan mode](/docs/en/permission-modes#analyze-before-you-edit-with-plan-mode) | Reloaded from disk |
| Rules with `paths:` frontmatter | Claude Code reloads them [on demand](/docs/en/memory#path-specific-rules) |
| A subdirectory's CLAUDE.md and `.claude/rules/` files | Claude Code reloads them [on demand](/docs/en/memory#how-claude-md-files-load) |
| Files Claude read or edited | On v2.1.345 or later, Claude gets the paths of up to five of the most recently modified files, so it can read them again |
| Invoked skill bodies | Added back up to a per-skill and a total [token limit](/docs/en/skills#skill-content-lifecycle); oldest dropped first |
| [Background commands](/docs/en/interactive-mode#background-bash-commands) and background [subagents](/docs/en/sub-agents#run-subagents-in-foreground-or-background) | Keep running. Claude Code reminds Claude which ones are still running so it doesn't start a duplicate |
| Context that hooks added earlier | Summarized with the rest of the conversation |
| [SessionStart hooks](/docs/en/hooks-guide#re-inject-context-after-compaction) that match the `compact` source | Claude Code runs them and adds their output to the compacted context |
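
The last row gives you a way to restore context that a summary might lose. This minimal sketch builds a SessionStart hook that matches the `compact` source and prints a reminder. The JSON shape is an assumption to check against the [hooks guide](/docs/en/hooks-guide#re-inject-context-after-compaction), and the reminder text is hypothetical.

```python
import json
import shlex

# Hypothetical reminder to restore after each compaction.
reminder = "Reminder: run npm test before committing."

# Assumed shape of a hooks entry in a settings file; verify against the hooks guide.
settings = {
    "hooks": {
        "SessionStart": [
            {
                # Match only the compact source.
                "matcher": "compact",
                "hooks": [
                    {
                        "type": "command",
                        # shlex.quote keeps the reminder a single shell argument.
                        "command": f"echo {shlex.quote(reminder)}",
                    }
                ],
            }
        ]
    }
}

print(json.dumps(settings, indent=2))
```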

If a file's name appears with the `Referenced file` label after compaction, Claude has only that file's path, not its contents.
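
To picture which files stay referenced, this sketch keeps the paths of the five most recently modified files and discards the rest. It models the behavior described in the table rather than Claude Code's implementation. The function name, the timestamps, and the two `docs/` paths are hypothetical.

```python
def paths_after_compaction(touched: dict[str, int], limit: int = 5) -> list[str]:
    """Hypothetical helper: return the newest paths, without file contents."""
    newest_first = sorted(touched, key=lambda path: touched[path], reverse=True)
    return newest_first[:limit]


# Hypothetical modification times (larger means more recent).
touched = {
    "src/api/auth.ts": 600,
    "auth.test.ts": 500,
    "middleware.ts": 400,
    "src/lib/tokens.ts": 300,
    "docs/setup.md": 200,   # hypothetical file
    "docs/legacy.md": 100,  # hypothetical file, the oldest of the six
}

kept = paths_after_compaction(touched)
print(kept)  # five paths; docs/legacy.md is left out
```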

[Path-scoped rules](/docs/en/memory#path-specific-rules) and nested CLAUDE.md files load into the conversation history on demand, so compaction can summarize them away with everything else. To keep a rule across compaction, put it in the project-root `.claude/rules/` without `paths:` frontmatter, or move it to the project-root CLAUDE.md.
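
To find rules that compaction could summarize away, you can check each file in the project-root `.claude/rules/` for `paths:` frontmatter. This is a rough sketch that assumes frontmatter sits between `---` lines at the top of the file and scans for the key instead of parsing YAML. The helper names, sample rules, and glob pattern are hypothetical.

```python
from pathlib import Path


def is_path_scoped(text: str) -> bool:
    """Hypothetical helper: True if the leading frontmatter has a paths: key."""
    lines = text.splitlines()
    if not lines or lines[0].strip() != "---":
        return False  # no frontmatter, so the rule is unscoped
    for line in lines[1:]:
        if line.strip() == "---":
            return False  # frontmatter ended without a paths: key
        if line.startswith("paths:"):
            return True
    return False


# Hypothetical rule contents.
scoped_rule = '---\npaths:\n  - "src/api/**/*.ts"\n---\nValidate all input.\n'
unscoped_rule = "Run the tests before committing.\n"

print(is_path_scoped(scoped_rule))    # True
print(is_path_scoped(unscoped_rule))  # False

# Report on the real rules directory, if the project has one.
rules_dir = Path(".claude/rules")
if rules_dir.is_dir():
    for rule in sorted(rules_dir.rglob("*.md")):
        scoped = is_path_scoped(rule.read_text(encoding="utf-8"))
        print(rule, "on demand" if scoped else "reloaded from disk")
```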

Skill bodies are added back after compaction, but large skills are truncated to fit the per-skill cap, and the oldest invoked skills are dropped once the total budget is exceeded. Truncation keeps the start of the file, so put the most important instructions near the top of `SKILL.md`.
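
The two limits interact roughly as in this sketch, which truncates each skill to the per-skill cap and then fills the total budget from the newest skill backward. It is one way to model the described behavior, not Claude Code's implementation. The function name, the caps, and the `lint` and `deploy` skills are hypothetical; see the [token limit](/docs/en/skills#skill-content-lifecycle) reference for the real values.

```python
Skill = tuple[str, list[int]]  # (name, token IDs)


def restore_skills(invoked: list[Skill], per_skill_cap: int, total_budget: int) -> list[Skill]:
    """Hypothetical model. `invoked` is ordered oldest first."""
    kept: list[Skill] = []
    used = 0
    for name, tokens in reversed(invoked):  # newest skill gets budget first
        body = tokens[:per_skill_cap]       # truncation keeps the start of the file
        if used + len(body) > total_budget:
            break                           # this skill and all older ones are dropped
        kept.append((name, body))
        used += len(body)
    kept.reverse()                          # restore invocation order
    return kept


invoked = [
    ("lint", list(range(300))),         # hypothetical, oldest
    ("deploy", list(range(900))),       # hypothetical, larger than the cap
    ("commit-push", list(range(620))),  # newest
]

# Hypothetical limits chosen to show both effects.
restored = restore_skills(invoked, per_skill_cap=700, total_budget=1400)
print([(name, len(body)) for name, body in restored])
# [('deploy', 700), ('commit-push', 620)]
```

In this run `deploy` loses its last 200 tokens and `lint` is dropped entirely, even though it is the smallest skill.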

## When your context fills up

Claude Code compacts automatically as you approach the [auto-compact window](/docs/en/model-config#context-window-and-auto-compaction), so a long conversation doesn't end your session. The automatic pass works the same way as the `/compact` step in the timeline. See [When context fills up](/docs/en/how-claude-code-works#when-context-fills-up) for what it preserves. Claude Code can also compact a conversation you leave idle; see [idle compaction](/docs/en/settings-reference#idlecompaction) for when that happens.

You can also act before the automatic pass runs:

* **Compact with a focus**: run `/compact` with instructions, like `/compact focus on the auth bug fix`, before starting a long new task. The summary keeps what you choose instead of what the automatic pass guesses is important.
* **Compact part of the conversation**: run `/rewind`, select a message, and choose **Summarize from here** or **Summarize up to here**. See [Rewind and summarize](/docs/en/checkpointing#rewind-and-summarize) for what each option keeps and how to guide the summary.
* **Compact earlier or later**: run [`/autocompact`](/docs/en/commands#all-commands) with a token count, like `/autocompact 500k`, to set how full the context window gets before the automatic pass runs. See [Set the auto-compact window](/docs/en/model-config#set-the-auto-compact-window) for accepted values and overrides.
* **Clear between tasks**: run `/clear` when switching to unrelated work. Old conversation crowds out the files you need next and costs tokens on every message.
* **Delegate large reads**: send research to a [subagent](/docs/en/sub-agents) so the file contents stay in its context window, not yours.
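
To see why old conversation costs tokens on every message, this sketch compares starting an unrelated task with and without `/clear`, using the example session's numbers. It assumes one request per message, a hypothetical 1,000 new tokens per message, and that `/clear` leaves only the startup content. It counts tokens sent, not price, so it ignores prompt caching.

```python
STARTUP_TOKENS = 7_850   # sum of the "Before you type" rows
SESSION_TOKENS = 22_225  # in use at the end of the example session


def total_input_tokens(start: int, per_message: int, messages: int) -> int:
    """Hypothetical model: each message resends the whole context so far."""
    context = start
    total = 0
    for _ in range(messages):
        context += per_message  # the new message joins the context
        total += context        # the full context is sent with the request
    return total


# Assumption: 10 messages that each add 1,000 tokens.
without_clear = total_input_tokens(SESSION_TOKENS, 1_000, 10)
with_clear = total_input_tokens(STARTUP_TOKENS, 1_000, 10)

print(without_clear)               # 277250
print(with_clear)                  # 133500
print(without_clear - with_clear)  # 143750
```

Under these assumptions, the 14,375 tokens of leftover conversation are sent again with each of the 10 messages.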

If you need a larger window rather than a smaller conversation, choose a model with a 1 million token context window. Fable models, Sonnet 5 and later, Haiku 5.5, Opus 4.6 and later, and Sonnet 4.6 support the 1M window. See [Extended context](/docs/en/model-config#extended-context) for availability by plan and how to select a `[1m]` model variant. To keep a session from compacting well before it reaches 1M tokens, see [Compaction near 400K on a 1M model](/docs/en/model-config#compaction-near-400k-on-a-1m-model).

The point where automatic compaction runs depends on your model and configuration. See [Default auto-compact thresholds](/docs/en/model-config#default-auto-compact-thresholds) for the threshold per model. If Claude Code assumes the wrong window for your model ID, such as an [LLM gateway](/docs/en/llm-gateway) alias, see [Correct the window for a gateway or custom model ID](/docs/en/model-config#correct-the-window-for-a-gateway-or-custom-model-id).
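
A rough estimate shows how much the threshold matters. This sketch assumes context grows at a steady rate and that compaction runs once usage reaches the threshold, which simplifies the real behavior. The function name, the 5,000 tokens per turn, and the 200,000-token threshold are hypothetical; 500,000 comes from the `/autocompact 500k` example.

```python
import math


def turns_until_threshold(in_use: int, per_turn: int, threshold: int) -> int:
    """Hypothetical estimate of turns left before usage reaches the threshold."""
    remaining = threshold - in_use
    return max(0, math.ceil(remaining / per_turn))  # 0 if already at or past it


IN_USE = 22_225   # tokens in use at the end of the example session
PER_TURN = 5_000  # assumption: steady growth per turn

print(turns_until_threshold(IN_USE, PER_TURN, 200_000))  # 36
print(turns_until_threshold(IN_USE, PER_TURN, 500_000))  # 96
```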

## Check your own session

The timeline uses representative numbers. To see your actual context usage at any point, run `/context`. It shows a live breakdown by category, including which CLAUDE.md and auto memory files loaded, along with optimization suggestions. Run `/memory` to open and edit those files.

In [fullscreen mode](/docs/en/fullscreen), run `/context all` to see the per-file list.

## Related resources

For deeper coverage of the features shown in the timeline, see these pages:

* [Extend Claude Code](/docs/en/features-overview): when to use CLAUDE.md vs skills vs rules vs hooks vs MCP
* [Store instructions and memories](/docs/en/memory): CLAUDE.md hierarchy and auto memory
* [Subagents](/docs/en/sub-agents): delegate research to a separate context window
* [Best practices](/docs/en/best-practices#keep-cost-and-context-down): keep sessions focused and costs down
* [Prompt caching](/docs/en/prompt-caching): which actions invalidate the cached prefix
* [Reduce token usage](/docs/en/costs#reduce-token-usage): strategies for keeping context usage low