# Message your other Claude Code sessions
Source: https://code.claude.com/docs/en/cross-session-messaging

Let Claude list and message your other Claude Code sessions on this machine, and reach your sessions on other machines or in the cloud.

> [!NOTE]
>
> Cross-session messaging requires Claude Code v2.1.224 or later on macOS and Linux, including Linux inside WSL 2. On native Windows, it requires Claude Code v2.1.234 or later. When a session meets the requirements, messaging is on with nothing to enable. See [Availability](#availability) for provider requirements and how to confirm a session has it.

Cross-session messaging lets Claude deliver a message from one of your Claude Code sessions to another. When a change in one session breaks what another is building on, Claude can warn that session before you notice. When one session settles a question another is blocked on, Claude can send the answer across.

A message is a piece of text one Claude writes to another, never the sender's conversation history or files. To move a whole conversation or its context, [resume the session](/docs/en/sessions#resume-a-session) instead.

## When to use cross-session messaging

Use messaging when one of your sessions has something another session needs mid-task. Claude can send a message on its own when it sees the need, for example after making a change that affects work another session is doing, or you can ask it to send one. The common cases:

* **Hand over a finding**: when one session discovers a breaking change or makes a decision, Claude summarizes it for the session working on the affected area, instead of you re-explaining it there.
* **Coordinate parallel worktrees**: when sessions work on the same repository in separate [worktrees](/docs/en/worktrees), Claude can tell the other sessions what landed.
* **Get status from long-running work**: have the session running a migration or test run report back to the session you're watching, or ask it for status from there. If the long-running session is on this machine, Claude can also [ask it for one notice when it next goes idle or exits](#get-a-notice-when-another-session-goes-idle).
* **Message across machines**: reach one of your sessions on another machine or in the cloud.

## Message another session

When one of your sessions learns something another session needs, such as a finding, a status, or a decision, Claude passes it along instead of you copy-pasting between terminals. Claude discovers the target with `ListAgents` and sends with `SendMessage`, so you never call either tool yourself. Claude can decide to send a message without being asked, and you can also prompt for one.

To prompt one yourself, tell Claude what you want the other session to know or do. This example is a prompt you type, not a message Claude sends:

```text wrap theme={null}
Ask the session running in my other terminal whether the migration finished
```

Claude writes the actual message itself, so your prompt can leave the content to Claude. This prompt asks for a summary without dictating its wording, and what Claude sends varies:

```text wrap theme={null}
Explain what we just did to the session working on the payments API
```

To name the target yourself, mention the session in your prompt: type `@` followed by the first letters of the session's name and pick the session from the typeahead, the same way you [@-mention a subagent](/docs/en/sub-agents#invoke-subagents-explicitly). Requires Claude Code v2.1.232 or later. Claude Code inserts the mention, such as `@api-worker`, and tells Claude which session it names, so Claude can message that session without listing your sessions first. This prompt names the target with a mention:

```text wrap theme={null}
Let @api-worker know the schema migration finished
```

The typeahead lists your other live sessions on this machine. Two cases need more than the first letters of a name:

* **A session beyond this machine**: a cloud or Remote Control session appears in the typeahead only after Claude has listed or messaged your sessions beyond this machine, so ask Claude to list them first.
* **A name with a space or other characters outside letters, digits, hyphens, and underscores**: type it in double quotes, such as `@"release notes"`. When you pick the session from the typeahead, Claude Code inserts the quotes for you.
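
The quoting rule can be sketched as a small function. This is a minimal illustration, not Claude Code's own code: `format_mention` is a hypothetical name.

```python
import re

# Letters, digits, hyphens, and underscores need no quotes.
PLAIN_NAME = re.compile(r"[\w-]+")


def format_mention(name: str) -> str:
    """Hypothetical helper: return the @-mention text for a session name."""
    if PLAIN_NAME.fullmatch(name):
        return f"@{name}"
    # Any other character, such as a space, calls for double quotes.
    return f'@"{name}"'


print(format_mention("api-worker"))     # @api-worker
print(format_mention("release notes"))  # @"release notes"
```

The sketch doesn't handle a name that itself contains a double quote.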

You can also type the mention without the picker. When more than one live session answers to the mentioned name, Claude asks you which one you mean before sending.

To see how a message appears when it arrives, with an example, see [what a message looks like](#what-a-message-looks-like).

### Message delivery

The receiving Claude reads the message between tool calls during an active turn. When the receiving session is idle, Claude Code starts a new turn with the message.

A message from another session arrives as plain text. If it mentions a file or an [MCP resource](/docs/en/mcp#use-mcp-resources) with `@`, Claude sees the mention as written and Claude Code attaches nothing, whether the message starts a new turn or arrives during one. Claude can still open a mentioned path on the receiving machine with its own tools, subject to that session's permissions.

Claude Code refuses to send a message that is too large, too frequent, or addressed to a target it won't deliver to, for example:

* The message is [over the size cap](#limitations).
* A rapid burst to a session on this machine has reached [what that session's inbox accepts](#limitations).
* A session beyond this machine is [listed as unable to receive cross-session messages](#message-sessions-on-other-machines).
* The reply target on this machine fails a safety check, such as a symlinked target. [Refusing to send a cross-session message](/docs/en/errors#refusing-to-send-a-cross-session-message) lists these checks.

When another session sends a message with the `SendMessage` tool, the receiving session checks the message against its own [inbound controls](#control-inbound-messages). The check ends in one of three outcomes:

* **Delivered**: Claude Code passes the message to the receiving Claude.
* **Held**: Claude Code sets the message aside, and delivers it when you approve it or when a later permission mode or settings change allows it.
* **Refused**: Claude Code drops the message without delivering it.

Once delivered, the message counts toward [usage](/docs/en/costs) like a prompt you type. The receiving Claude can reply to the sender with `SendMessage`, except in the cases under [Replies from other machines and cloud sessions](#replies-from-other-machines-and-cloud-sessions) and [Refuse messages or remove the `SendMessage` tool](#turn-off-cross-session-messaging).

Permission boundaries stay per-session. Claude is instructed never to ask another session for an action that was denied or blocked in its own session, or that its own permission settings would block, and to route that work back to you instead. On the receiving side, the [receiving session's own permission prompts and rules still apply](#how-a-session-treats-an-incoming-message) to anything the message asks for.

### Get a notice when another session goes idle

Claude can ask one of your sessions on this machine to send back one notice when that session next goes idle or exits. Idle here means the session finished a turn with nothing queued. Use it when you're waiting on a long task in another session and want to hear when it's done instead of checking. Requires Claude Code v2.1.236 or later in both sessions.

#### Ask for a notice

Tell Claude what you're waiting on. This prompt asks for a notice from the migration session:

```text wrap theme={null}
Tell me when the migration session finishes what it's working on
```

Claude subscribes with the `SendMessage` tool's `notify_when_idle` input, either attached to a message it's sending anyway or on its own. When the request goes on its own, Claude Code subscribes without starting a turn or spending tokens in the watched session, and sends the notice right away if that session is already idle. When the request is attached to a message, Claude Code delivers the message first and sends the notice later.

#### What each session shows

The watched session shows a line saying another process asked to be told when the session is next idle. The asking session shows the notice as a line naming the watched session. The line can include the time that session's turn finished and a one-line status from that turn. If the asking session is idle, Claude Code starts a new turn with the notice.

#### Limits

If no notice arrives within 12 hours, Claude Code drops the subscription and tells Claude, so it doesn't keep waiting.

Each side's [inbound controls](#control-inbound-messages) apply to a notice the same way they apply to a message:

* **`refuse` on either side**: nothing arrives. The watched session drops the request without recording or answering it, so the subscription expires unanswered after 12 hours, and an asking session with `refuse` never subscribes.
* **`hold` on either side**: the notice arrives in reduced form. The watched session leaves the one-line status out, and the asking session shows the notice in your transcript without delivering it to Claude.

Only the Claude in your main conversation can subscribe, and only to your sessions on this machine. When Claude asks for a notice from any other target, such as a teammate, a subagent, or a session beyond this machine, Claude Code refuses the whole call, including any message attached to it.
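
The limits above can be summarized as a decision function. This is a sketch rather than Claude Code's logic: `idle_notice`, its parameters, and its return strings are hypothetical.

```python
def idle_notice(asking: str, watched: str, target_is_local_session: bool = True) -> str:
    """Hypothetical model of a notify_when_idle request from the main conversation.

    `asking` and `watched` are each side's crossSessionInbound value.
    """
    if not target_is_local_session:
        # Teammates, subagents, and sessions beyond this machine are rejected.
        return "call refused"
    if asking == "refuse":
        return "never subscribes"
    if watched == "refuse":
        # The watched session drops the request, so it times out unanswered.
        return "expires after 12 hours"
    if "hold" in (asking, watched):
        # The watched session leaves the one-line status out, and the asking session
        # shows the notice in the transcript without delivering it to Claude.
        return "arrives with less"
    return "delivered to Claude, status may be included"


print(idle_notice("accept", "hold"))  # arrives with less
```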

### See which sessions Claude can reach

Claude finds a message's target on its own, so you don't need to run anything before asking it to send. To see for yourself which sessions Claude can reach, run the `/list-agents` command. The first line, when present, is this session's own name, the one your other sessions use to message it. The rows below it are the sessions Claude can reach:

* **Subagents**: agents running inside the current session.
* **Teammates**: this session's own [agent team](/docs/en/agent-teams) teammates.
* **Your other local sessions**: Claude Code sessions running on the same machine, including [background sessions](/docs/en/agent-view). A session appears only when it binds an [inbox socket](#the-sessions-inbox-socket).
* **Your [cloud sessions](/docs/en/claude-code-on-the-web)**: shown while this session is connected to [Remote Control](/docs/en/remote-control).
* **Your Remote Control sessions on other machines**: shown while this session is connected to [Remote Control](/docs/en/remote-control), and labeled `Remote Control`. Claude Code shows `offline` as the status of a session whose Remote Control connection has dropped.

While this session is connected to [Remote Control](/docs/en/remote-control), Claude Code withholds some details of your local sessions from the `/list-agents` output, without changing what Claude itself sees when it looks for a session to message:

* **Working directories**: it leaves out each local session's working directory.
* **Session names**: it leaves out any session name it can't attribute to a person, so a row left with no name reads `(unnamed session)`.
* **The first line**: it leaves out the line with this session's own name unless you typed that name at this terminal since you launched or last resumed the session, either with `--name` or with `/rename` followed by the name.

When the output lists anything, it ends with a note saying details were withheld. Running `/rename` followed by an unused name at a session's own keyboard gives that session a name that appears in the output.

A session answers to the name you set with the [`/rename`](/docs/en/commands) command or the [`--name`](/docs/en/cli-reference#cli-flags) flag. When you don't set one, Claude Code names the session itself. For an interactive session, that is the name shown in [listings of running sessions](/docs/en/sessions#name-your-sessions).

Unless this session is connected to Remote Control, Claude Code shows each local session's working directory in the `/list-agents` output, so you can tell same-named sessions apart when they run in different directories.

Claude addresses the message in one of two ways, depending on how many live sessions answer to the name:

* **One session answers to the name**: Claude Code delivers the message on the name alone.
* **Several sessions share the name, or Claude Code couldn't check everywhere your sessions run**: Claude adds a short identifier to each row of its listing and uses the identifier in the address.
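
The choice between the two address forms comes down to one check. In this minimal sketch, `needs_identifier` and its parameters are hypothetical, and the format of the short identifier is left out.

```python
def needs_identifier(sessions_answering: int, checked_everywhere: bool) -> bool:
    """Hypothetical check: does the address need a short identifier besides the name?"""
    # sessions_answering is how many live sessions answer to the name.
    ambiguous = sessions_answering > 1
    return ambiguous or not checked_everywhere


print(needs_identifier(1, checked_everywhere=True))   # False
print(needs_identifier(2, checked_everywhere=True))   # True
print(needs_identifier(1, checked_everywhere=False))  # True
```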

### Message sessions on other machines

How a message travels, and whether it passes through Anthropic servers, depends on where the target session runs:

| Where the other session runs | How the message travels |
| :- | :- |
| On this machine | Over a per-session socket on macOS and Linux, or a per-session named pipe on native Windows, never through Anthropic servers |
| On another of your machines | Through Anthropic servers, arriving over that machine's [Remote Control](/docs/en/remote-control) connection |
| In the [cloud](/docs/en/claude-code-on-the-web) | Through Anthropic servers, straight to the cloud session |

Starting a conversation with a session on another of your machines requires Claude Code v2.1.225 or later.

A session's row in [the listing](#see-which-sessions-claude-can-reach) can show a condition that changes what happens when Claude messages that session:

* **`offline`**: that session's Remote Control connection has dropped. The message goes through, but arrives only after that session's machine reconnects.
* **`can't receive cross-session messages (off in that session)`**: messaging [isn't available](#availability) in that session, or its [`crossSessionInbound`](/docs/en/settings-reference#crosssessioninbound) value is `refuse`. Claude Code refuses a message to that session before the message leaves this machine. The result under Claude's `SendMessage` call begins `Not sent` and names the reason. Once the cause is fixed in that session, a later listing no longer shows this condition, and Claude can message that session.
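
The routing table and the two listing conditions combine roughly as follows. This is an illustrative sketch: `ROUTES`, `send_outcome`, and the location and condition labels are hypothetical names, and other refusal reasons are ignored.

```python
from typing import Optional

# Hypothetical labels for the rows of the routing table.
ROUTES = {
    "this machine": "local socket or named pipe",
    "other machine": "Anthropic servers, then Remote Control",
    "cloud": "Anthropic servers, straight to the cloud session",
}


def send_outcome(location: str, condition: Optional[str] = None) -> str:
    """Hypothetical summary of what happens to a message for a listed session."""
    if condition == "cant_receive":
        # Refused before the message leaves this machine.
        return "Not sent"
    route = ROUTES[location]
    if condition == "offline":
        # The send goes through, but arrival waits for the machine to reconnect.
        return f"via {route} (arrives after reconnect)"
    return f"via {route}"


print(send_outcome("this machine"))           # via local socket or named pipe
print(send_outcome("cloud", "cant_receive"))  # Not sent
```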

A session inside a container and a session on the host can't reach each other. Two sessions inside the same container can still message each other, including on a [self-hosted runner](/docs/en/self-hosted-environments). A session inside WSL 2 and a native Windows session on the same computer can't reach each other either.

To require your approval before Claude's messages go beyond this machine, set [`isolatePeerMachines`](#require-approval-for-cross-machine-messages).

#### Replies from other machines and cloud sessions

A [cloud session](/docs/en/claude-code-on-the-web), including one on a [self-hosted runner](/docs/en/self-hosted-environments), can't use `SendMessage` to answer a message from another machine, even when the message carries a [reply address](#what-a-message-looks-like). The message still arrives. Read the cloud session's response in its transcript at [claude.ai/code](https://claude.ai/code).

To receive a reply from a session on another of your machines, connect your session to Remote Control before Claude sends. Otherwise the message carries no [reply address](#what-a-message-looks-like), and the receiving Claude can't answer it.
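
For a message that crosses machines, the two reply rules can be sketched like this. The function and its labels are hypothetical, and the sketch assumes no deny rule has removed `SendMessage` from the receiving session.

```python
def can_reply(receiver: str, sender_on_remote_control: bool) -> bool:
    """Hypothetical check: can the receiver answer a cross-machine message?

    Assumption: SendMessage is not denied in the receiving session.
    """
    if receiver == "cloud":
        # A cloud session can't answer, even when a reply address is present.
        return False
    # The message carries a reply address only if the sender was connected at send time.
    return sender_on_remote_control


print(can_reply("cloud", True))           # False
print(can_reply("other machine", True))   # True
print(can_reply("other machine", False))  # False
```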

## How a session treats an incoming message

When session A messages session B, Claude Code tells B's Claude that the message came from another session, not from you, and limits what the message can do:

* **It can't approve anything**: a message from another session never counts as your consent, so it can't answer a pending permission prompt on your behalf.
* **Commands don't run**: a command in the message's text, such as `/compact`, arrives as plain text. Claude Code never executes it.
* **Permissions still apply**: when Claude acts on the message, Claude Code checks Claude's tool calls against the receiving session's permission mode and rules.

### What a message looks like

When a message arrives, Claude Code shows it in the conversation as a dim one-line preview, and the preview line stays in the conversation afterward. The preview carries the sender's name and the first line of the message, cut with `…` when it's long, such as `› Message from @api-worker: Schema migration finished (ctrl+o to expand)`.

Any of these shows you the full text:

* Press `Ctrl+O` to open the [transcript viewer](/docs/en/interactive-mode#transcript-viewer) and read the full text under the sender's session name.

  If Claude is busy and hasn't received the message yet, scroll to the end of the transcript, where the message is listed under `Waiting to be delivered`. Requires Claude Code v2.1.309 or later.

* In [fullscreen rendering](/docs/en/fullscreen#use-the-mouse), click a preview line that leaves part of the message out to expand it in place.

* In a session started with [`--verbose`](/docs/en/cli-reference#cli-flags), Claude Code shows the full text instead of the preview.

The preview shortens only what you see. Whether or not you expand it, Claude reads the full message.

Claude receives the message with the sender's name and a reply address, except for a [one-way cross-machine message](#message-sessions-on-other-machines), which carries no reply address.

This example is a message one Claude wrote to another, as its full text reads when you expand it:

```text wrap theme={null}
Schema migration finished
The new column is tenant_id, and rebasing on main is safe now.
```
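
A sketch of how that two-line message could collapse into the one-line preview. `preview` and `max_chars` are hypothetical, the cutoff length isn't described here so the caller passes one, and the sketch adds the expand hint shown in the example preview above.

```python
def preview(sender: str, message: str, max_chars: int) -> str:
    """Hypothetical preview builder. The caller chooses the cutoff."""
    first_line = message.split("\n", 1)[0]
    if len(first_line) > max_chars:
        # Reserve one character for the ellipsis.
        first_line = first_line[: max_chars - 1] + "…"
    return f"› Message from @{sender}: {first_line} (ctrl+o to expand)"


text = (
    "Schema migration finished\n"
    "The new column is tenant_id, and rebasing on main is safe now."
)
# › Message from @api-worker: Schema migration finished (ctrl+o to expand)
line = preview("api-worker", text, max_chars=80)
```

Because the preview shows only the first line, a message that opens with a short summary is easier to scan.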

### Control inbound messages

Set [`crossSessionInbound`](/docs/en/settings-reference#crosssessioninbound) to choose what a session does with these messages:

* Messages that your other sessions send with the `SendMessage` tool or [through the desktop app](/docs/en/desktop#work-across-sessions)
* Messages posted to the session's [inbox socket](#the-sessions-inbox-socket)

The setting takes the following values:

| Value | Behavior |
| :- | :- |
| `accept` | Claude Code delivers each message to Claude |
| `hold` | Claude Code shows a notice for each message and doesn't deliver it. If an `accept` later applies, per the [precedence rules](/docs/en/settings-reference#crosssessioninbound), Claude Code releases the held messages |
| `refuse` | Claude Code drops each message without delivering it |

Beyond editing a settings file, you can select the value in the `/config` row **Messages from your other sessions**. Claude Code writes the value you select to your user settings. The row requires Claude Code v2.1.232 or later and doesn't appear while managed settings or the `--settings` flag sets the key, since a user-settings value wouldn't apply then. Claude Code rejects the `/config crossSessionInbound=value` shorthand for this key.

When no value applies under the [precedence rules](/docs/en/settings-reference#crosssessioninbound), Claude Code decides per message from the two sessions' permission modes, with exceptions such as messages [refused in some Agent SDK apps](#non-interactive-sessions). It groups sessions that [bypass permission prompts](/docs/en/permission-modes#skip-all-checks-with-bypasspermissions-mode) into one class, and every other session into the other. Plan mode counts as bypassing in interactive terminal sessions where bypass permissions are available. The [auto](/docs/en/permission-modes#eliminate-prompts-with-auto-mode), `acceptEdits`, and `dontAsk` modes count as prompting. The outcome depends on the receiving session's class:

* **The receiving session prompts for permissions**: Claude Code delivers each message. It holds one for your approval only when the sending session identifies itself as bypassing permission prompts.
* **The receiving session bypasses permission prompts**: Claude Code holds each message for your approval by default. It delivers one when the sending session identifies itself as also bypassing.
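
Read together, the two rules say the default delivers a message when both sessions fall in the same class and holds it otherwise. A minimal sketch, assuming the precedence rules have already produced one effective value or none: `bypasses`, `inbound_decision`, and their parameters are hypothetical, and exceptions such as the Agent SDK case and own-child messages are left out.

```python
from typing import Optional


def bypasses(mode: str, interactive_terminal: bool = False,
             bypass_available: bool = False) -> bool:
    """Hypothetical classifier: True for the bypassing class, False for prompting."""
    if mode == "plan":
        return interactive_terminal and bypass_available
    # auto, acceptEdits, dontAsk, and every other mode count as prompting.
    return mode == "bypassPermissions"


def inbound_decision(setting: Optional[str], receiver_bypasses: bool,
                     sender_claims_bypass: bool) -> str:
    """Assumption: `setting` is the effective crossSessionInbound value, or None."""
    if setting is not None:
        return {"accept": "delivered", "hold": "held", "refuse": "refused"}[setting]
    # Default: same class delivers, mismatched classes hold for approval.
    return "delivered" if receiver_bypasses == sender_claims_bypass else "held"


print(inbound_decision(None, bypasses("acceptEdits"), True))         # held
print(inbound_decision(None, bypasses("bypassPermissions"), True))   # delivered
print(inbound_decision("refuse", bypasses("auto"), False))           # refused
```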

When the default holds a message in an interactive terminal session, Claude Code opens an approval dialog there. The dialog shows the sender and a preview:

* **Approve** delivers that one message to Claude.
* **Deny**, or dismissing the dialog, drops it.
* When the dialog stays unanswered past the [`dialogExpiry`](/docs/en/settings-reference#dialogexpiry) deadline, Claude Code closes it and drops the message. The deadline defaults to five minutes.
* While no terminal is attached to a [background session](/docs/en/agent-view), Claude Code leaves the dialog open past the deadline. After you attach, if the dialog stays unanswered for a full deadline period, Claude Code closes it and drops the message.
* If this session's permission-mode class changes while messages are held, Claude Code re-applies the inbound rules, delivers the messages they now accept, and shows a notice.

The desktop app can't show the approval dialog, so a held message waits until the `dialogExpiry` deadline, as in [non-interactive sessions](#non-interactive-sessions).

Claude Code holds at most 100 messages, and past that drops the oldest.
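
One way to picture held messages is a bounded queue that is re-checked when the inbound rules change. This sketch uses Python's `collections.deque` purely as a stand-in. The `held` and `release` names are hypothetical, and the data structure Claude Code uses internally may differ.

```python
from collections import deque
from typing import Callable

# Stand-in structure: a full deque with maxlen drops its oldest item on append.
held = deque(maxlen=100)


def release(queue: deque, accepts: Callable[[str], bool]) -> list:
    """Hypothetical re-check: remove and return the messages the rules now accept."""
    delivered = [message for message in queue if accepts(message)]
    remaining = [message for message in queue if not accepts(message)]
    queue.clear()
    queue.extend(remaining)
    return delivered


for n in range(1, 102):
    held.append(f"message {n}")

print(len(held), held[0])  # 100 message 2
```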

### Non-interactive sessions

Claude Code binds an inbox socket for a [`claude -p`](/docs/en/headless) session just as it does for an interactive one, so a long-running `-p` worker can receive messages and appears in the listing. When you start a session in [bare mode](/docs/en/headless#start-faster-with-bare-mode), Claude Code doesn't bind the socket, so that session can't receive messages and doesn't appear in the agent list.

A `-p` session can't show the approval dialog. When the [inbound default](#control-inbound-messages) holds a message there, Claude Code keeps it for the same [`dialogExpiry`](/docs/en/settings-reference#dialogexpiry) deadline the dialog uses, five minutes by default:

* **Before the deadline**: if a mode or settings change allows the message, Claude Code delivers it.
* **Past the deadline**: Claude Code drops the message and reports it as expired to a sender it can reach.

Set `dialogExpiry` to `"never"` to keep default-held messages until the session ends. A message held by an explicit `hold` setting doesn't expire; Claude Code delivers it when an `accept` later applies.
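
The expiry rules for a `-p` session can be sketched as below. `is_expired` and its labels are hypothetical, and representing `"never"` as `None` is an assumption made for the example.

```python
from datetime import timedelta
from typing import Optional

DEFAULT_EXPIRY = timedelta(minutes=5)


def is_expired(held_by: str, age: timedelta,
               expiry: Optional[timedelta] = DEFAULT_EXPIRY) -> bool:
    """Hypothetical check. Assumption: expiry=None stands for dialogExpiry "never"."""
    if held_by == "explicit hold":
        # Waits for a later "accept" instead of timing out.
        return False
    if expiry is None:
        # Kept until the session ends.
        return False
    return age > expiry


six_minutes = timedelta(minutes=6)
print(is_expired("default", six_minutes))               # True
print(is_expired("default", six_minutes, expiry=None))  # False
print(is_expired("explicit hold", six_minutes))         # False
```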

To let a `-p` worker take messages unattended, set [`crossSessionInbound`](/docs/en/settings-reference#crosssessioninbound) to `accept` in one of these places:

* **The worker's `--settings` value**: the worker takes messages even when the project's `.claude/settings.json` sets `hold` or `refuse`. A `hold` or `refuse` in managed settings or `.claude/settings.local.json` still applies.
* **Your `~/.claude/settings.json`**: the value applies to your other sessions too and doesn't override a project's `hold` or `refuse`.
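
As a sketch of the first option, this builds the command line for such a worker without running it. `worker_command`, the prompt, and the session name are hypothetical, and it assumes `--settings` takes an inline JSON string and that `--name` can be combined with `-p`.

```python
import json
import shlex


def worker_command(prompt: str, name: str) -> list:
    """Hypothetical helper: argv for a -p worker that accepts inbound messages."""
    # Assumption: --settings accepts inline JSON, and --name works with -p.
    settings = json.dumps({"crossSessionInbound": "accept"})
    return ["claude", "-p", prompt, "--name", name, "--settings", settings]


argv = worker_command("Run the migration", "migration-worker")
# claude -p 'Run the migration' --name migration-worker --settings '{"crossSessionInbound": "accept"}'
print(shlex.join(argv))
```

Passing `argv` to `subprocess.run` as a list avoids having to quote the JSON value for a shell.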

> [!NOTE]
>
> To let an [Agent SDK](/docs/en/agent-sdk/overview) app on macOS or Linux receive messages from sessions whose config directory differs from the app's, set `crossSessionInbound` to `accept` in the SDK's [`settings` option](/docs/en/agent-sdk/typescript#options). Claude Code v2.1.349 and later can refuse those messages when your app sets [`CLAUDE_CONFIG_DIR`](/docs/en/env-vars) and excludes the `user` [setting source](/docs/en/agent-sdk/claude-code-features#control-filesystem-settings-with-settingsources). Use `accept` only when you trust the sessions that can message the app.

### The session's inbox socket

Read this section when a session you expect isn't in the agent list, when you want a script or hook to post into a session, or when a sandboxed command can't reach the socket.

Claude Code binds an inbox socket for each session with cross-session messaging enabled, where other sessions on the machine deliver messages. The socket is a Unix domain socket on macOS and Linux, including Linux inside WSL 2, and a named pipe on native Windows. For which session kinds bind one, see [Non-interactive sessions](#non-interactive-sessions).

You can find the socket's path in two places:

* `/status` shows it in the `Peer address` row. The path is prefixed with `uds:`.
* Claude Code exports it to [hooks](/docs/en/hooks) and Bash commands as the [`CLAUDE_CODE_MESSAGING_SOCKET`](/docs/en/env-vars#variables) environment variable. In a session that starts with messaging on, Claude Code exports the variable before any hook runs, including `SessionStart`.

On macOS and Linux, Claude Code restricts the socket to your operating-system user. On native Windows, it instead requires each connection to authenticate first with a key that only your operating-system user can read. Either way, on a shared machine another user's sessions can't deliver to it.

On macOS and Linux, Claude Code also refuses to create the socket in a directory it can't accept, for example one that another user owns, and uses a private per-user directory, `/tmp/cc-socks-<uid>`, instead. When it can't accept any directory, the session runs without an inbox: Claude Code shows a notice, `/status` shows `unavailable` and the reason in its `Peer address` row, and the [`--debug`](/docs/en/cli-reference#cli-flags) log records the full refusal.

#### Post to the inbox socket from a script

Claude Code exports a token for the session's inbox socket as the [`CLAUDE_CODE_MESSAGING_TOKEN`](/docs/en/env-vars#variables) environment variable. A script posting to its own session's socket can send `{"type":"auth","token":"<token>"}` as the first line of its connection, where `<token>` is the value of `CLAUDE_CODE_MESSAGING_TOKEN`. Whether Claude Code requires the line depends on the platform:

* **macOS and Linux, including WSL 2**: the line is optional.
* **Native Windows**: the line is required. Claude Code closes any connection whose first line isn't a valid auth line and delivers nothing from that connection.

Open the connection only when the message you're posting is ready. Claude Code closes a connection that hasn't sent a complete line within 30 seconds, so capture a slow command's output first and then open the connection to send it.
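
A minimal sketch for macOS and Linux that captures output first, then connects and sends the auth line. All function names are hypothetical. The format of the message line itself isn't described here, so the sketch leaves it to a caller-supplied `encode` function.

```python
import json
import os
import socket
import subprocess
from typing import Callable, Optional


def build_payload(token: Optional[str], message_line: str) -> bytes:
    """Hypothetical helper. Each line ends with a newline."""
    lines = []
    if token:
        # The auth line must be the first line of the connection.
        lines.append(json.dumps({"type": "auth", "token": token}, separators=(",", ":")))
    lines.append(message_line)
    return "".join(line + "\n" for line in lines).encode()


def report_command(argv: list, encode: Callable[[str], str]) -> None:
    """Run a command, then post its output. `encode` builds the one-line message."""
    # Finish the slow work before connecting, to stay inside the 30-second window.
    result = subprocess.run(argv, capture_output=True, text=True)
    payload = build_payload(
        os.environ.get("CLAUDE_CODE_MESSAGING_TOKEN"), encode(result.stdout)
    )
    path = os.environ["CLAUDE_CODE_MESSAGING_SOCKET"]
    # The inbox is a Unix domain socket on macOS and Linux.
    with socket.socket(socket.AF_UNIX, socket.SOCK_STREAM) as conn:
        conn.connect(path)
        conn.sendall(payload)
```

Native Windows uses a named pipe, so the connection step would differ there.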

Claude Code runs messages arriving on the socket through the same [inbound controls](#control-inbound-messages) as any other peer message, with one exception and one prerequisite:

* **Own-child messages**: when no `crossSessionInbound` value applies, Claude Code delivers a message it verifies came from the session's own child processes, such as a hook or Bash command posting back to its own session's socket.
  * On Linux, including inside WSL 2, Claude Code can verify by process evidence even for a child that has already exited. On macOS, it can do so only while the posting process is still running. On native Windows, and in a container where Claude Code runs as process ID 1, it has no process evidence at all.
  * Where process evidence is missing, Claude Code instead verifies a child that sent the session's exported [`CLAUDE_CODE_MESSAGING_TOKEN`](/docs/en/env-vars#variables) in the auth line that opened its connection. On native Windows, that token is the only way Claude Code verifies an own-child message.
  * When Claude Code can verify neither way, it treats the message like any other that asserts no permission class, so a session that bypasses permission prompts holds it for your approval.
* **Sandboxed sessions**: control whether a Bash command can reach the socket from inside the [sandbox](/docs/en/sandboxing) with the sandbox's Unix-socket settings, [`sandbox.network.allowAllUnixSockets` and `sandbox.network.allowUnixSockets`](/docs/en/settings-reference#sandbox-settings).
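
The own-child check can be modeled as process evidence first, token second. This is a sketch of the rules as described, with hypothetical function names, parameters, and platform labels, and it checks the token when process evidence is missing.

```python
def has_process_evidence(platform: str, poster_running: bool, runs_as_pid_1: bool) -> bool:
    """Hypothetical check: can the sender be identified from process information?"""
    if platform == "windows" or runs_as_pid_1:
        return False
    if platform == "macos":
        return poster_running
    # Linux, including WSL 2, keeps evidence even after the child exits.
    return True


def verified_own_child(platform: str, poster_running: bool, runs_as_pid_1: bool,
                       is_child: bool, sent_valid_token: bool) -> bool:
    """Where process evidence is missing, the token verifies the child instead."""
    if has_process_evidence(platform, poster_running, runs_as_pid_1):
        return is_child
    return sent_valid_token


# A hook on macOS that has already exited, without and with the auth line.
print(verified_own_child("macos", False, False, True, False))  # False
print(verified_own_child("macos", False, False, True, True))   # True
```

Under this reading, sending the auth line keeps a script verifiable in the cases where process evidence is missing.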

#### Revoke a messaging token you shared by accident

To revoke a [`CLAUDE_CODE_MESSAGING_TOKEN`](/docs/en/env-vars#variables) that you pasted or uploaded somewhere, restart the computer that Claude Code runs on. The token can still work after you exit Claude Code, because sessions can keep running in the [background](/docs/en/agent-view).

## Restrict cross-session messaging

You can require your approval before Claude's `SendMessage` tool reaches a cloud session or a Remote Control session on another machine. You can also refuse the messages your other sessions send with that tool, or remove the tool from a session.

### Require approval for cross-machine messages

Set [`isolatePeerMachines`](/docs/en/settings-reference#isolatepeermachines) to `true` to require your explicit approval before Claude's `SendMessage` reaches a session beyond this machine:

```json theme={null}
{
  "isolatePeerMachines": true
}
```

With this set, Claude Code asks for your approval before Claude's message to a session beyond this machine leaves, even in `bypassPermissions` mode, which skips ordinary permission prompts. A checked-in `.claude/settings.json` can turn the requirement on but not off. The `--settings` flag or another [higher-precedence source](/docs/en/settings-reference#isolatepeermachines) can override that file's `true`.

### Refuse messages or remove the `SendMessage` tool

To limit what a session receives or what Claude sends, use either or both controls:

* **Incoming messages**: set `crossSessionInbound` to `refuse`, and Claude Code discards [the messages this setting covers](#control-inbound-messages). A `refuse` in `.claude/settings.local.json` applies over every other source. The `--settings` flag and [other sources](/docs/en/settings-reference#crosssessioninbound) can override a `refuse` in `.claude/settings.json` or your user settings.
* **Sending and listing**: to remove the `SendMessage` and `ListAgents` tools, add [permission deny rules](/docs/en/permissions#match-all-uses-of-a-tool) naming them.

Administrators can set the deny rules and the `refuse` value for an organization in [managed settings](/docs/en/managed-settings):

```json theme={null}
{
  "permissions": {
    "deny": ["SendMessage", "ListAgents"]
  },
  "crossSessionInbound": "refuse"
}
```

With this in place, Claude Code still binds each session's inbox socket, but drops every message that arrives on it without delivering anything to Claude. Denying `SendMessage` also removes messaging to subagents and agent-team teammates, since the same tool serves both. A refusing session shows no visible change in its own `/status` or in the listings of other sessions on the same machine. To confirm the refusal, check the settings files that apply to that session rather than its status.
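
A small sketch for that check: it lists which settings files set `crossSessionInbound`, without resolving precedence between them. `inbound_values` is a hypothetical helper. It assumes you run it from the project root, and it doesn't see managed settings or a `--settings` value unless you add their paths.

```python
import json
from pathlib import Path


def inbound_values(paths: list) -> dict:
    """Hypothetical helper: map each file that sets crossSessionInbound to its value."""
    found = {}
    for path in paths:
        try:
            settings = json.loads(path.read_text(encoding="utf-8"))
        except OSError:
            # Skip files that are missing or unreadable.
            continue
        if "crossSessionInbound" in settings:
            found[str(path)] = settings["crossSessionInbound"]
    return found


# Assumption: the current directory is the project root.
candidates = [
    Path.home() / ".claude" / "settings.json",
    Path(".claude") / "settings.json",
    Path(".claude") / "settings.local.json",
]
for file_name, value in inbound_values(candidates).items():
    print(f"{file_name}: {value}")
```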

## Availability

Cross-session messaging requires Claude Code v2.1.224 or later on macOS, Linux, and WSL 2, and v2.1.234 or later on native Windows. Availability, and which sessions Claude can message, also depend on your operating system, provider, and configuration:

* **Operating system**: available on macOS, Windows, and Linux, including Linux inside WSL 2.

* **Sessions on this machine**: available on every provider, including Amazon Bedrock, Claude Platform on AWS, Google Cloud's Agent Platform, and Microsoft Foundry, and in sessions that run with [feature-flag fetching](/docs/en/env-vars#features-that-need-feature-flag-fetching) off. On those providers, and with flag fetching off, same-machine messaging requires Claude Code v2.1.248 or later. Claude Code delivers these messages over a [per-session socket on your machine](#the-sessions-inbox-socket), never through Anthropic servers.

  To stop a session from receiving them, set [`crossSessionInbound`](#turn-off-cross-session-messaging) to `refuse`.

* **Sessions beyond this machine**: Claude finds your [cloud sessions](/docs/en/claude-code-on-the-web) and your sessions on other machines only from a session that is connected to Remote Control. That connection needs a claude.ai sign-in as this session's active authentication, plus the other [Remote Control requirements](/docs/en/remote-control#requirements). Claude can't find those sessions with an API key or on Amazon Bedrock, Claude Platform on AWS, Google Cloud's Agent Platform, or Microsoft Foundry.
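
The version requirements for same-machine messaging can be checked with a short sketch. The function names are hypothetical, and it assumes the output of `claude --version` contains a dotted three-part version number.

```python
import re


def minimum_version(native_windows: bool, listed_provider_or_flags_off: bool) -> tuple:
    """Hypothetical lookup of the lowest version that supports same-machine messaging."""
    if listed_provider_or_flags_off:
        return (2, 1, 248)
    return (2, 1, 234) if native_windows else (2, 1, 224)


def parse_version(text: str) -> tuple:
    """Assumption: the text contains a version shaped like major.minor.patch."""
    match = re.search(r"(\d+)\.(\d+)\.(\d+)", text)
    if match is None:
        raise ValueError(f"no version number in {text!r}")
    return tuple(int(part) for part in match.groups())


# Integer tuples compare numerically, so 2.1.99 sorts below 2.1.224.
installed = parse_version("2.1.230")
print(installed >= minimum_version(False, False))  # True
print(installed >= minimum_version(True, False))   # False
```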

To check a session, type `/list-agents`, also available as `/peers`. The result tells you whether the session lacks the feature entirely or something narrower blocked a message, such as a missing `SendMessage` tool or a refused send:

* **`/list-agents` isn't recognized**: the session doesn't have cross-session messaging. Work through the requirements above, starting with `claude --version` for the version requirement.
* **`/list-agents` works but a send didn't arrive**: messaging is on, and something narrower applies:
  * **Deny rules**: a [permission deny rule](#turn-off-cross-session-messaging) removes the `SendMessage` and `ListAgents` tools.
  * **Inbound controls**: the [receiving session's inbound controls](#control-inbound-messages) can hold or drop what you send it.
  * **Cloud session missing**: a cloud session appears only while this session is connected to [Remote Control](/docs/en/remote-control).
  * **Other-machine session missing**: a session on another of your machines appears only when it runs with [Remote Control](/docs/en/remote-control) and this session is connected as well.
  * **Other-machine session `offline`**: a message to a session listed as `offline` goes through, but [arrives only after that session's machine reconnects](#message-sessions-on-other-machines).
  * **Cloud or other-machine session `can't receive cross-session messages`**: a message to a session listed with this condition [doesn't leave this machine](#message-sessions-on-other-machines), and the result under `SendMessage` begins `Not sent`.
  * **Long exchange between sessions**: if an exchange [paused or stopped after many replies](#limitations), type a prompt in the sending session to resume it.
  * **Older cloud or other-machine session missing**: Claude Code reads those session lists newest first and stops after a bounded number of pages, so Claude can't message a session by name if it falls beyond those pages.
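
The last case follows from how a bounded, newest-first lookup behaves. The sketch below illustrates the effect only: the function, the session names, the page size, and the page limit are all hypothetical, not Claude Code's actual values.

```python
from itertools import islice


def is_reachable(pages, name, max_pages):
    """Hypothetical lookup: search only the first max_pages pages."""
    return any(name in page for page in islice(pages, max_pages))


PAGE_SIZE = 2  # hypothetical
MAX_PAGES = 3  # hypothetical

# Seven hypothetical sessions, newest first: session-7 down to session-1.
names = [f"session-{n}" for n in range(7, 0, -1)]
pages = [names[i:i + PAGE_SIZE] for i in range(0, len(names), PAGE_SIZE)]

print(is_reachable(pages, "session-2", MAX_PAGES))  # True: on page 3
print(is_reachable(pages, "session-1", MAX_PAGES))  # False: on page 4, never read
```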

In a session with messaging, `/status` also shows a `Peer address` row with the session's own inbox address, or `unavailable` and the reason when Claude Code [couldn't set up an inbox](#the-sessions-inbox-socket).

## Limitations

The limits here are properties of the messaging channel itself and apply wherever the feature runs. For platform and provider gaps, see [Availability](#availability) instead.

* **Plain text only**: Claude sends only plain text across sessions. Structured [agent team](/docs/en/agent-teams) protocol messages stay within a team.
* **Same-machine message size is capped**: Claude Code refuses a message to a session on this machine once its serialized form passes about a million characters. The refusal [names the exact sizes](/docs/en/errors#message-too-large-for-cross-session-delivery). Nothing reaches the receiving session.
* **Rapid bursts to one session are refused at the sender**: once a rapid burst of messages to a session on this machine reaches the limit that session's inbox accepts, Claude Code refuses further sends in the sending session. The [refusal names the burst](/docs/en/errors#too-many-messages-to-this-session-just-now) and tells Claude to batch the rest into one message or wait.
* **Message loops are throttled**: in the receiving session, Claude Code rate-limits repeated messages per sender, drops identical repeats arriving within a short window, and queues at most 50 accepted messages for Claude to read.
* **Slower loops on this machine can continue**: two sessions that answer each other slowly enough not to be throttled can exchange thousands of messages without a prompt from you, and each delivered message [counts toward usage](#message-delivery). To stop the exchange, end one of the sessions or [stop it from receiving messages](#turn-off-cross-session-messaging). To end a [background session](/docs/en/agent-view#attach-to-a-session), attach to it and run `/stop`.
* **Sending can pause after a long exchange**: if a session's `SendMessage` result begins `Not delivered: this session keeps answering other sessions`, type a prompt in that session to resume sending.
* **Some long reply chains can be cut off**: when a chain of replies grows long, delivery can stop, for example in a chain that includes a session [beyond this machine](#message-sessions-on-other-machines). To continue the exchange, type a prompt in one of the sessions in the chain.

## Related resources

* [Subagents](/docs/en/sub-agents#resume-subagents) and [agent teams](/docs/en/agent-teams#messages-between-agents): messaging within a single session or team
* [Background agents](/docs/en/agent-view): dispatch and monitor the parallel sessions you might message
* [Remote Control](/docs/en/remote-control): connect this session to reach your sessions on other machines
* [Channels](/docs/en/channels): push external events, such as CI results or chat messages, into a session
* [Settings](/docs/en/settings-reference#all-settings): `crossSessionInbound`, `isolatePeerMachines`, and `dialogExpiry`
* [Permission modes](/docs/en/permission-modes): the modes behind the inbound default's two classes
* [Tools reference](/docs/en/tools-reference): the `ListAgents` and `SendMessage` rows in the tools table
* [Run agents in parallel](/docs/en/agents): compare the ways Claude Code runs multiple agents