# Debug your configuration
Source: https://code.claude.com/docs/en/debug-your-config

Diagnose why CLAUDE.md, settings, hooks, MCP servers, or skills aren't taking effect. Use /context, /doctor, /hooks, and /mcp to see what actually loaded.

When Claude ignores an instruction or a feature you configured doesn't appear, the cause is usually that the file didn't load, it loaded from a different location than you expected, or another file overrode it. This guide shows how to inspect what Claude Code actually loaded so you can narrow down which applies.

For installation, authentication, and connectivity problems, see [Troubleshoot installation and login](/docs/en/troubleshoot-install) instead.

## See what loaded into context

The `/context` command shows everything occupying the context window for the current session, broken down by category: system prompt, system tools, MCP tools, custom subagents (with the source each loaded from), memory files, skills, and conversation messages. Run it first to confirm whether your `CLAUDE.md`, rules, or skill descriptions are present at all. The skills section in `/context` also includes [bundled skills](/docs/en/skills#bundled-skills), which `/skills` doesn't list.

In [fullscreen mode](/docs/en/fullscreen), `/context` collapses the per-item breakdown, so run `/context all` to expand it.

For detail on a specific category, follow up with the dedicated command:

| Command | Shows |
| :- | :- |
| `/memory` | Memory file locations across user and project scopes with the option to open each in your editor, plus access to saved memories and the auto memory toggle |
| `/skills` | Available skills from project, user, and plugin sources |
| `/hooks` | Active hook configurations |
| `/mcp` | Connected MCP servers and their status |
| `/permissions` | Resolved allow and deny rules currently in effect |
| `/doctor` | Setup checkup: installation health, invalid settings files, unused extensions, duplicate [subagent](/docs/en/sub-agents) names in the same directory, and checked-in `CLAUDE.md` content Claude can derive from the codebase, with proposed fixes |
| `/debug [issue]` | Enables debug logging for the session and prompts Claude to diagnose using the log output and settings paths |
| `/status` | Active settings sources, including whether managed settings are in effect |

If a memory file is missing from the `/context` breakdown, check its location against [how CLAUDE.md files load](/docs/en/memory#how-claude-md-files-load). Subdirectory `CLAUDE.md` files load on demand rather than at session start, so they don't appear in that breakdown.
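
To predict which files should appear in that breakdown, you can list them by location first. This is a minimal sketch: `list_memory_files` is a hypothetical helper, and it assumes you pass the directory you launch Claude Code from and that `.claude/CLAUDE.md` in that directory also loads at startup.

```bash
# Hypothetical helper, not a Claude Code command.
# Labels each CLAUDE.md under a directory by when it is expected to load.
list_memory_files() {
  local root="${1:-.}"
  root="${root%/}"  # drop a trailing slash so the comparisons below match
  find "$root" -name CLAUDE.md -not -path '*/node_modules/*' | sort |
    while IFS= read -r file; do
      case "$file" in
        # Assumption: these two locations load at session start.
        "$root/CLAUDE.md" | "$root/.claude/CLAUDE.md") echo "startup    $file" ;;
        # Anything deeper is treated as a subdirectory file.
        *) echo "on demand  $file" ;;
      esac
    done
}

list_memory_files .
```

The sketch only looks downward from the directory you give it, so it won't report user-scope files. Use `/memory` for those.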

If `/context` confirms the file loaded but Claude still isn't following a particular instruction, the issue is likely how the instruction is written rather than whether it loaded. CLAUDE.md works well for the kinds of guidance you'd give a new teammate, such as project conventions, build commands, and where files belong.

Adherence drops when an instruction is vague enough to interpret multiple ways, when two files give conflicting direction, or when the file has grown long enough that individual rules get less attention. [Write effective instructions](/docs/en/memory#write-effective-instructions) covers the specificity, size, and structure patterns that keep adherence high.
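
Conflicts and file length are easy to check from the shell. The sketch below prints every line that mentions a topic across your `CLAUDE.md` files, then their line counts. The `find_topic` helper and the `npm` topic are hypothetical.

```bash
# Hypothetical helper: print each CLAUDE.md line that mentions a topic,
# ignoring case, so conflicting instructions show up side by side.
find_topic() {
  local topic="$1" root="${2:-.}"
  grep -rniF --include='CLAUDE.md' -e "$topic" "$root" ||
    echo "No mention of '$topic' under $root"
}

find_topic npm .  # "npm" is an example topic

# Line counts, to spot files that have grown long.
find . -name CLAUDE.md -exec wc -l {} +
```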

> [!NOTE]
>
> CLAUDE.md and permissions solve different problems. CLAUDE.md tells Claude how your project works so it makes good decisions. To block an action, use [permissions](/docs/en/permissions) or [hooks](/docs/en/hooks). A Bash or PowerShell permission rule can miss the same command written another way, so it [isn't a security boundary](/docs/en/permissions#bash-rule-limits).
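
As an illustration of blocking with a hook, the sketch below writes a `PreToolUse` script that catches a few spellings of a delete command. It assumes the hook receives the tool call as JSON on stdin and that exit status 2 blocks the call; confirm both in the [hooks reference](/docs/en/hooks). The script name and sample payload are hypothetical.

```bash
# Write the hook to a temporary directory (hypothetical name and location).
hook="$(mktemp -d)/block-deletes.sh"
cat > "$hook" <<'EOF'
#!/usr/bin/env bash
# Assumption: the tool call arrives as JSON on stdin.
payload=$(cat)
# Match rm as a word (including /bin/rm or after an escaped newline) or a -delete flag.
pattern='(^|[^[:alnum:]_.-]|\\n)rm[[:space:]]|[[:space:]]-delete([^[:alnum:]_-]|$)'
if printf '%s' "$payload" | grep -Eq "$pattern"; then
  echo "Blocked: command looks like a delete" >&2
  exit 2  # Assumption: status 2 tells Claude Code to block the call.
fi
exit 0
EOF
chmod +x "$hook"

# Try it with a hypothetical payload before registering it in settings.
echo '{"tool_name":"Bash","tool_input":{"command":"/bin/rm -rf build"}}' |
  bash "$hook" || echo "exit status $?"
```

This script is still text matching over the raw payload, so it can flag harmless text and miss other ways to delete files. Treat it as a guardrail against mistakes.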

## Check resolved settings

Settings merge across managed, user, project, and local scopes. Managed settings take precedence when present. Among the rest, the narrower scope overrides the broader one: local overrides project, and project overrides user. Some settings can also be set by command-line flags or [environment variables](/docs/en/env-vars), which act as another override layer. When a setting doesn't seem to apply, another scope or an environment variable is usually overriding the value you set.
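
A quick way to spot an override is to list the files that mention a key, in local, project, user order. This is a rough sketch: `which_scope` is a hypothetical helper, `model` is an example key, and it assumes the default file locations. It doesn't see managed settings, flags, or environment variables.

```bash
# Hypothetical helper: print the settings files that mention a key,
# highest-precedence file first.
which_scope() {
  local key="$1" project="${2:-.}" file
  # Assumption: default locations, with CLAUDE_CONFIG_DIR unset.
  for file in \
    "$project/.claude/settings.local.json" \
    "$project/.claude/settings.json" \
    "$HOME/.claude/settings.json"; do
    # Plain text match on the quoted key, so nested keys and values also count.
    if [ -f "$file" ] && grep -qF "\"$key\"" "$file"; then
      echo "$file"
    fi
  done
}

which_scope model
```

For a single-value key, the first file printed is the likely winner among these three. List-valued keys may combine across scopes instead.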

To find invalid settings files, run `claude doctor` from your terminal. It prints read-only installation and settings diagnostics without starting a session. For a full checkup that also proposes fixes and asks before applying them, run [`/doctor`](/docs/en/commands#all-commands) inside a session.

Run `/status` to see which settings sources are active, including whether managed settings are in effect. To understand which scope Claude Code uses for a given key, see [Settings precedence](/docs/en/settings#settings-precedence).

## Check MCP servers

Run `/mcp` to see your servers and their connection status. A server can be defined correctly but still not provide tools for a few common reasons:

* In an interactive terminal session, project-scoped servers in `.mcp.json` can require a one-time approval. If `/mcp` shows the server as pending approval, restart Claude Code and approve the server when asked. If you rejected the server when asked, run `claude mcp reset-project-choices`, then restart Claude Code and approve it.
* A server that fails to start shows as failed in `/mcp`. Relative file paths in `command` or `args` are a frequent cause, since they resolve against the directory you launched Claude Code from rather than the location of `.mcp.json`.
* A server that shows as connected but lists zero tools has started successfully but isn't returning a tool list. Select **Reconnect** from `/mcp`. If the count stays at zero, run `claude --debug=mcp` and read the server's stderr in the debug log at `~/.claude/debug/<session-id>.txt`.
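
To rule out the relative-path cause, you can generate the entry with an absolute path. This minimal sketch prints a `.mcp.json` body to stdout without touching your files. The `mcp_entry` helper, the server name, `server.js`, the `node` command, and `LOG_LEVEL` are all hypothetical.

```bash
# Hypothetical helper: print a .mcp.json body whose script path is absolute.
mcp_entry() {
  local name="$1" script="$2" abs
  # Resolve the script's directory now, so the launch directory no longer matters.
  abs="$(cd "$(dirname "$script")" && pwd)/$(basename "$script")"
  # Assumptions: a Node.js server, an example LOG_LEVEL variable, and a path
  # with no characters that need JSON escaping.
  cat <<EOF
{
  "mcpServers": {
    "$name": {
      "command": "node",
      "args": ["$abs"],
      "env": { "LOG_LEVEL": "debug" }
    }
  }
}
EOF
}

mcp_entry my-server ./server.js
```

An absolute path is specific to your machine, so it may not work for teammates if you commit the file.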

For configuration locations and scope rules, see [MCP](/docs/en/mcp#mcp-installation-scopes).

## Check hooks

If a hook you defined doesn't appear when you run `/hooks`, check for these causes:

* The hook is defined in a standalone file. Hooks go under the `"hooks"` key in a [settings file](/docs/en/settings#settings-files).
* The `matcher` value is an array instead of a single string. Claude Code lists the entry as an invalid setting when you start an interactive session and in `claude doctor`. If the array is under `PreToolUse`, `PermissionRequest`, or `PreSkillShellCommand`, none of that file's other hooks load either.
* The hook is in a skill's frontmatter, and neither you nor Claude has invoked the skill yet in this session. Invoke it or ask Claude to, then run `/hooks` again. If the hook still doesn't appear, check for other causes, such as [frontmatter that didn't parse](/docs/en/skills#skill-not-triggering) or one of the [limits on skill hooks](/docs/en/hooks#limits-on-skill-hooks).
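
For comparison with your own file, the sketch below writes a settings file with a hook under the `"hooks"` key and a string `matcher`, then searches it for array matchers. The inner `type` and `command` layout is assumed from the usual command-hook shape, and `find_array_matchers` and the log path are hypothetical.

```bash
# Write an example settings file to a temporary directory.
# Assumption: command hooks use this nested type/command layout.
example="$(mktemp -d)/settings.json"
cat > "$example" <<'EOF'
{
  "hooks": {
    "PreToolUse": [
      {
        "matcher": "Edit|Write",
        "hooks": [
          { "type": "command", "command": "echo fired >> /tmp/hook-test.log" }
        ]
      }
    ]
  }
}
EOF

# Hypothetical helper: print lines where matcher opens an array.
# It only catches a bracket on the same line as the key.
find_array_matchers() {
  grep -nE '"matcher"[[:space:]]*:[[:space:]]*\[' "$1" ||
    echo "No array matchers in $1"
}

find_array_matchers "$example"
```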

If the hook appears but doesn't fire, the matcher is the usual cause. Check it for these mistakes:

* A `,` separator never matches on versions before v2.1.191, where a comma falls through to regex evaluation. The `matcher` field is a single string that uses `|` to match multiple tool names, for example `"Edit|Write"`. From v2.1.191, `,` is equivalent, so `"Edit,Write"` matches the same tools. Use `|` if you're on an earlier version.
* A misspelled tool name produces a matcher that matches nothing, so the hook fails silently.
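
Because a misspelling produces no error, it can help to compare each name in a matcher against names you know are valid. This is a sketch for plain name lists only, not regex matchers. The `check_matcher` helper is hypothetical, and its list holds just four example tool names.

```bash
# Hypothetical helper: split a matcher on | or , and check each name.
check_matcher() {
  # Assumption: a partial list; add the other tools you match on.
  local known=" Bash Edit Write Read "
  printf '%s\n' "$1" | tr '|,' '\n\n' | while IFS= read -r name; do
    # The comparison is case-sensitive, like hook matching.
    case "$known" in
      *" $name "*) echo "ok       $name" ;;
      *) echo "unknown  $name" ;;
    esac
  done
}

check_matcher "Edit|write"
# ok       Edit
# unknown  write
```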

When you edit `settings.json`, the change takes effect in the running session after a brief file-stability delay, even if you create the file or the project's `.claude/` folder itself after the session started. You don't need to restart. Before v2.1.257, Claude Code didn't detect edits in a `.claude/` folder created after the session started.

If `/hooks` still shows the old definition a few seconds after you save, run `/hooks` again to refresh the view.

If `/hooks` shows the hook but it still doesn't fire, watch hook evaluation live: start a session with `claude --debug` and trigger the tool call. See [Debug hooks](/docs/en/hooks#debug-hooks) for the log format and [hooks troubleshooting](/docs/en/hooks-guide#limitations-and-troubleshooting) for common failure patterns.
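
After you trigger the tool call, you can search the debug log from a second terminal. This sketch assumes `claude --debug` writes to `~/.claude/debug/<session-id>.txt` and that the most recently modified file belongs to your session. The `search_latest_log` helper and the `hook` search term are hypothetical.

```bash
# Hypothetical helper: search the newest debug log for a term, ignoring case.
search_latest_log() {
  local term="$1" dir="${2:-$HOME/.claude/debug}" latest
  # Assumption: the most recently modified log is the session you are debugging.
  latest=$(ls -t "$dir"/*.txt 2>/dev/null | head -n 1) || true
  if [ -z "$latest" ]; then
    echo "No debug logs in $dir"
    return 0
  fi
  grep -inF -e "$term" "$latest" || echo "No match for '$term' in $latest"
}

search_latest_log hook
```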

## Test against a clean configuration

Start with [`claude --safe-mode`](/docs/en/cli-reference#cli-flags), which launches a session with your customizations disabled, including:

* `CLAUDE.md`
* Skills, plugins, and hooks
* MCP servers
* Custom commands and agents
* Custom output styles
* Custom keybindings
* Auto memory, workflows, custom themes, and LSP servers
* Status line and file-suggestion commands

Authentication, model selection, built-in tools, and permissions work normally. If the problem disappears in safe mode, the cause is one of the items safe mode disabled. To find it, use the check for that item, such as [See what loaded into context](#see-what-loaded-into-context), [Check MCP servers](#check-mcp-servers), or [Check hooks](#check-hooks).

If your organization manages Claude Code, some managed configuration stays on in safe mode:

* The policy in managed settings
* Status line and file-suggestion commands set in managed settings
* Command, HTTP, prompt, and agent hooks set in managed settings
* Command, HTTP, prompt, and agent [hooks](/docs/en/plugins/components#hooks) in [force-enabled plugins](/docs/en/plugins/loading#find-where-a-plugin-is-enabled), in v2.1.326 or later
* [Your organization's mods](/docs/en/plugins/mods/admin#install-your-organizations-mods), in v2.1.326 or later

Safe mode turns off the following managed configuration:

* Managed skills, `CLAUDE.md` files, and MCP servers
* Skills, agents, commands, and MCP servers in force-enabled plugins

If the problem persists in safe mode, or you suspect your settings themselves, start a session with none of your own configuration and check whether the problem still occurs.

**1. Create an empty directory and change into it**

In your shell, with no Claude Code session running, create the directory and move into it:

> **Bash or Zsh**
>
> ```bash
> mkdir -p ~/claude-clean/empty && cd ~/claude-clean/empty
> ```

> **PowerShell**
>
> ```powershell
> New-Item -ItemType Directory -Force "$HOME/claude-clean/empty" | Out-Null
> Set-Location "$HOME/claude-clean/empty"
> ```

**2. Start Claude Code with a clean configuration directory**

From the same shell, set [`CLAUDE_CONFIG_DIR`](/docs/en/env-vars) to a fresh directory in place of `~/.claude`, and pass [`--setting-sources user`](/docs/en/cli-reference#cli-flags) to turn off project configuration such as `.claude/settings.json`, `CLAUDE.md`, and `.mcp.json`:

> **Bash or Zsh**
>
> The variable applies to this one launch.
>
> ```bash
> CLAUDE_CONFIG_DIR=~/claude-clean/config claude --setting-sources user
> ```

> **PowerShell**
>
> The variable stays set for the rest of this PowerShell session, so later `claude` launches in the same window keep using the clean directory. To return to your usual directory, run `Remove-Item Env:CLAUDE_CONFIG_DIR` before the next launch.
>
> ```powershell
> $env:CLAUDE_CONFIG_DIR = "$HOME/claude-clean/config"
> claude --setting-sources user
> ```

On the first launch, you go through the first-run setup screens again, a sign that the clean configuration directory is in effect. Managed settings still apply, and [connectors](/docs/en/mcp#use-mcp-servers-from-claude-ai) still load if you log in with a claude.ai account.

**3. Reproduce the problem**

Repeat what triggered the problem in the clean session:

* **Problem gone**: the cause is in your user or project configuration. Copy `~/.claude.json` and the files in `~/.claude` into `~/claude-clean/config` one at a time, and repeat the clean launch after each copy to see whether the problem returns. If none brings the problem back, test your project configuration: go to your project directory in the same shell and start Claude Code without `--setting-sources user`. In Bash or Zsh, run `CLAUDE_CONFIG_DIR=~/claude-clean/config claude`. In PowerShell, the variable is still set, so run `claude`.
* **Problem persists**: the cause is outside your user and project configuration. Run `/status` in the session to check for managed settings, check your shell for [environment variables](/docs/en/env-vars), then see [Troubleshooting](/docs/en/troubleshooting).
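
The copy-and-retest loop for the "problem gone" case can be sketched as a small Bash function. The `restore_one` helper is hypothetical, and `settings.json` is only an example of an item to restore first.

```bash
# Hypothetical helper: copy one file or folder into the clean config directory.
restore_one() {
  local item="${1%/}"  # drop a trailing slash so cp copies the folder itself
  local clean="${2:-$HOME/claude-clean/config}"
  mkdir -p "$clean" &&
    cp -R "$item" "$clean/" &&
    echo "Restored $(basename "$item")"
}

# Example round, repeated once per item from ~/claude-clean/empty:
#   restore_one ~/.claude/settings.json
#   CLAUDE_CONFIG_DIR=~/claude-clean/config claude --setting-sources user
```

Copies accumulate, so the item you restored just before the problem returned is the likely cause. Your originals in `~/.claude` stay untouched.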

## Check common causes

Most configuration surprises trace back to a small set of location and syntax rules. Check these before assuming a bug:

| Symptom | Cause | Fix |
| :- | :- | :- |
| Hook never fires | `matcher` is a JSON array instead of a string | Use a single string with `\|` to match multiple tools, for example `"Edit\|Write"`. See [matcher patterns](/docs/en/hooks#matcher-patterns). |
| Hook never fires | `matcher` uses `,` as a separator on a version before v2.1.191 | Claude Code v2.1.191 or later treats `,` as a list separator like `\|`. Earlier versions evaluate a comma as a literal character, so `"Edit,Write"` matches nothing. Use `\|` instead, or upgrade Claude Code. |
| Hook never fires | `matcher` value is lowercase, for example `"bash"` | Matching is case-sensitive. Tool names are capitalized: `Bash`, `Edit`, `Write`, `Read`. |
| Hook never fires | Hooks are defined in a standalone file instead of `settings.json` | There is no standalone hooks file for project or user config. Define hooks under the `"hooks"` key in `settings.json`. Only [plugins](/docs/en/plugins/components#hooks) load a separate `hooks/hooks.json`. See [hook configuration](/docs/en/hooks). |
| Permissions or hooks set globally are ignored | Configuration was added to `~/.claude.json` | `~/.claude.json` holds app state and UI toggles. `permissions`, `hooks`, and `env` belong in `~/.claude/settings.json`. These are two different files. |
| A `settings.json` value seems ignored | The same key is set in `settings.local.json` | `settings.local.json` overrides `settings.json`, and both override `~/.claude/settings.json`. See [settings precedence](/docs/en/settings#settings-precedence). |
| Skill doesn't appear in `/skills` | Skill file is at `.claude/skills/name.md` instead of in a folder | Use a folder with `SKILL.md` inside: `.claude/skills/name/SKILL.md`. |
| Skill appears in `/skills` but Claude never invokes it | Skill has `disable-model-invocation: true` in its frontmatter, or its description doesn't match how you phrase the request | Check the badge in `/skills`: a "user-only" label means Claude won't trigger it on its own. See [skill invocation](/docs/en/skills). |
| Subdirectory `CLAUDE.md` instructions seem ignored | Subdirectory files load on demand, not at session start | To load a subdirectory's `CLAUDE.md`, ask Claude to read another file in that subdirectory. See [when subdirectory files load](/docs/en/memory#how-claude-md-files-load). |
| Subagent ignores `CLAUDE.md` instructions | The built-in Explore and Plan agents skip `CLAUDE.md` at startup. A custom subagent loads it the same way the main conversation does, unless it has [`omitClaudeMd`](/docs/en/sub-agents#supported-frontmatter-fields) set in its definition | For Explore or Plan, restate the instruction in your delegating prompt. For a subagent that sets `omitClaudeMd`, remove the field. For any other custom subagent, put critical instructions in the agent file body, which becomes the agent's system prompt. See [what loads at startup](/docs/en/sub-agents#what-loads-at-startup). |
| Cleanup logic never runs at session end | No `SessionEnd` hook configured | Add a `SessionEnd` hook in `settings.json`. See the [hook events list](/docs/en/hooks#hook-events). |
| MCP servers in `.mcp.json` never load | File is under `.claude/`, or its servers sit under a top-level `servers` key, as in VS Code's `mcp.json`, instead of `mcpServers` | Project MCP config goes at the repository root as `.mcp.json`, not inside `.claude/`, with servers under the `mcpServers` key. See [MCP configuration](/docs/en/mcp). |
| MCP servers added under `mcpServers` in `settings.json` never appear | `settings.json` does not read an `mcpServers` key | Define project servers in `.mcp.json` at the repository root, or run `claude mcp add --scope user` for user-scoped servers. See [MCP configuration](/docs/en/mcp). |
| Project MCP server added but its tools don't appear | You haven't approved the server, or you rejected it when asked | Approve the server. See [Check MCP servers](#check-mcp-servers). |
| MCP server fails to start from some directories | `command` or `args` uses a relative file path | Use absolute paths for local scripts. Executables on your `PATH` like `npx` or `uvx` work as-is. |
| MCP server starts without expected environment variables | The server's config entry doesn't set them, and they aren't in the environment Claude Code passes to stdio servers: its own environment, minus the [variables it strips from subprocesses](/docs/en/monitoring-usage#administrator-configuration) | Set per-server `env` inside the server's `.mcp.json` entry, which doesn't depend on the launch environment or workspace trust. |
| `Bash(rm *)` deny rule doesn't block `/bin/rm` or `find -delete` | Bash rules match the literal command string, not the underlying executable; see [what a Bash rule doesn't match](/docs/en/permissions#bash-rule-limits) | Use a [PreToolUse hook](/docs/en/hooks-guide). |
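
Several rows in the table are file-location mistakes that a script can check. This is a minimal sketch, assuming you run it from the repository root. The `check_layout` helper is hypothetical, uses plain text matching rather than JSON parsing, and doesn't replace `claude doctor`.

```bash
# Hypothetical helper: report four common layout mistakes in a project.
# Prints nothing when none of them is found.
check_layout() {
  local project="${1:-.}"  # Assumption: this is the repository root.

  if [ -f "$project/.claude/.mcp.json" ]; then
    echo "Move .claude/.mcp.json to the repository root"
  fi

  if [ -f "$project/.mcp.json" ] && ! grep -qF '"mcpServers"' "$project/.mcp.json"; then
    echo ".mcp.json has no mcpServers key"
  fi

  if [ -f "$project/.claude/settings.json" ] &&
    grep -qF '"mcpServers"' "$project/.claude/settings.json"; then
    echo "Move mcpServers from settings.json to .mcp.json"
  fi

  # Markdown files directly under skills/ aren't in a name/SKILL.md folder.
  if [ -d "$project/.claude/skills" ]; then
    find "$project/.claude/skills" -maxdepth 1 -type f -name '*.md' |
      while IFS= read -r file; do
        echo "Move $(basename "$file") to a folder as SKILL.md"
      done
  fi
}

check_layout .
```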

## Related resources

For full reference on each configuration surface, see the dedicated page:

* **[`.claude` directory reference](/docs/en/claude-directory)**: every config file location and what reads it
* **[Settings](/docs/en/settings)**: which file to use and which value Claude Code uses; the [settings reference](/docs/en/settings-reference) has the full key list
* **[Hooks reference](/docs/en/hooks)**: event names, payloads, and `--debug` output format
* **[MCP](/docs/en/mcp)**: server configuration, approval, and `/mcp` output
* **[Troubleshoot installation and login](/docs/en/troubleshoot-install)**: `command not found`, PATH, and authentication problems
* **[Troubleshooting](/docs/en/troubleshooting)**: performance, hangs, and search issues