# Launch sessions from links
Source: https://code.claude.com/docs/en/deep-links

Open a Claude Code terminal session from a URL. Embed `claude-cli://` links in runbooks, alerts, and dashboards so a click opens Claude Code in the right repo with the right prompt.

A deep link is a `claude-cli://` URL that opens Claude Code in a new terminal window. The URL can carry a working directory and a prompt to pre-fill.

Claude Code fills in the prompt but does not send it until you press Enter. Before links can open on a machine, send a prompt in an interactive Claude Code session there so that Claude Code [registers its `claude-cli://` handler](#registration-and-supported-platforms).

You can put a deep link anywhere that allows custom URL schemes, for example:

* An incident runbook step that opens the affected service's repo with a diagnostic prompt
* A monitoring alert or dashboard that links to an investigation prompt for a specific metric
* A CI failure notification that pre-fills the failing job's name

## How deep links work

The `claude-cli://` prefix is a custom URL scheme that Claude Code registers with your operating system, similar to how `mailto:` links open your email client. When you click a deep link:

1. The browser or app passes the URL to your operating system.
2. The operating system recognizes the `claude-cli://` prefix and starts Claude Code on your machine.
3. A new terminal window opens with Claude Code running in the directory the link specified, and the link's prompt text already in the input box.
4. You read the prompt, edit it if you want, and press Enter to send it.

The link itself can be hosted anywhere, but the session always opens locally on the computer where you clicked. See [Registration and supported platforms](#registration-and-supported-platforms) for which terminal emulator opens on each operating system.

The platform that displays the link must allow custom URL schemes. GitHub strips them; for details and a workaround, see [The link renders as plain text instead of being clickable](#the-link-renders-as-plain-text-instead-of-being-clickable).
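
Because a deep link is an ordinary URL, you can decode one to see its directory and prompt before you click it. The sketch below is a minimal inspector, not Claude Code's own parser: `describe_link` is a hypothetical helper. The parameters themselves are described in [Build a link](#build-a-link).

```python
from urllib.parse import parse_qs, urlsplit


def describe_link(url: str) -> dict:
    """Hypothetical helper: decode a claude-cli://open link's parameters."""
    parts = urlsplit(url)
    # The scheme selects the OS handler; "open" sits in the URL's host position.
    if parts.scheme != "claude-cli" or parts.netloc != "open":
        raise ValueError(f"not a claude-cli://open link: {url}")
    # parse_qs percent-decodes each value and returns a list per key.
    # This helper shows the first value in each list.
    return {key: values[0] for key, values in parse_qs(parts.query).items()}


print(describe_link("claude-cli://open?repo=acme/payments&q=review%20open%20PRs"))
# {'repo': 'acme/payments', 'q': 'review open PRs'}
```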

### What a launched session shows

When the session opens, a warning line below the input box reads `Prompt from an external link` and stays visible until you send or clear the prompt.

Permission rules and `CLAUDE.md` for the selected directory apply as they do in any other session. Claude Code may ask you to trust the directory first.

## Build a link

A deep link starts with `claude-cli://open`, followed by optional query parameters. The minimal form opens Claude Code in your home directory with an empty prompt:

```text theme={null}
claude-cli://open
```

To try a link without putting it on a page, paste it into your browser's address bar or [open it from the shell](#open-a-link-from-the-shell).

Add parameters to control where the session starts and what the prompt box contains:

| Parameter | Description |
| - | - |
| `q` | Text to pre-fill in the prompt box. [URL-encode](https://developer.mozilla.org/en-US/docs/Web/JavaScript/Reference/Global_Objects/encodeURIComponent) the value. Use `%0A` for line breaks in multi-line prompts. Maximum 5,000 characters. |
| `cwd` | Absolute path to use as the working directory. Network and UNC paths are rejected, and so are paths that contain `..` segments or invisible or bidirectional control characters. |
| `repo` | A GitHub `owner/name` slug. Claude Code resolves it to a local clone it has seen before and starts there. If you have no matching clone, the session opens in your home directory instead. |

`cwd` and `repo` are [two ways to set the working directory](#choose-between-cwd-and-repo). If you pass both, `cwd` takes precedence and `repo` is ignored, even if the `cwd` path does not exist.
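
If you generate links from a script, it can help to check values against these rules before publishing. The sketch below approximates them and is not Claude Code's validator. `check_params` is a hypothetical helper.

```python
import re
import unicodedata
from pathlib import PurePosixPath, PureWindowsPath
from typing import List, Optional

MAX_PROMPT_CHARS = 5000


def check_params(q: str = "", cwd: Optional[str] = None,
                 repo: Optional[str] = None) -> List[str]:
    """Hypothetical pre-publish check; returns a list of likely problems."""
    problems = []
    if len(q) > MAX_PROMPT_CHARS:
        problems.append("q is longer than 5,000 characters")
    if cwd is not None:
        if cwd.startswith(("\\\\", "//")):
            problems.append("cwd is a UNC path")
        elif not (PurePosixPath(cwd).is_absolute()
                  or PureWindowsPath(cwd).is_absolute()):
            problems.append("cwd is not absolute")
        # Split on both separators so Windows and POSIX paths are covered.
        if ".." in re.split(r"[\\/]", cwd):
            problems.append("cwd contains a .. segment")
        # Flag Unicode control (Cc) and format (Cf) characters.
        if any(unicodedata.category(ch) in ("Cc", "Cf") for ch in cwd):
            problems.append("cwd contains an invisible or control character")
        if repo is not None:
            problems.append("repo is ignored because cwd takes precedence")
    return problems


print(check_params(cwd="/srv/../etc", repo="acme/payments"))
# ['cwd contains a .. segment', 'repo is ignored because cwd takes precedence']
```

The check only inspects the string, so it cannot tell whether an ordinary-looking path is on a network mount.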

The following link points at a repository called `acme/payments` with a two-line diagnostic prompt. Replace `acme/payments` with your repository's `owner/name` slug when you build your own:

```text theme={null}
claude-cli://open?repo=acme/payments&q=Investigate%20the%20failed%20deploy%20of%20payments-api.%0ACheck%20recent%20commits%20to%20main%20and%20the%20last%20successful%20build.
```

Clicking it opens a new terminal window, starts Claude Code in your local clone of `acme/payments`, and fills the prompt box with the decoded text:

```text theme={null}
Investigate the failed deploy of payments-api.
Check recent commits to main and the last successful build.
```

You can edit the prompt before pressing Enter to send it. See [Choose between `cwd` and `repo`](#choose-between-cwd-and-repo) for how the local path is selected when you have multiple clones or worktrees.
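
To build links from plain text instead of encoding them by hand, a small helper is enough. This is a minimal sketch: `build_link` is a hypothetical name, and it uses Python's `quote` in place of `encodeURIComponent`.

```python
from typing import Optional
from urllib.parse import quote


def build_link(prompt: Optional[str] = None, *, cwd: Optional[str] = None,
               repo: Optional[str] = None) -> str:
    """Hypothetical helper that assembles a claude-cli://open link."""
    params = []
    # Slashes in cwd and repo are left readable.
    if cwd:
        params.append("cwd=" + quote(cwd, safe="/"))
    if repo:
        params.append("repo=" + quote(repo, safe="/"))
    # safe="" encodes every reserved character: space -> %20, newline -> %0A.
    if prompt:
        params.append("q=" + quote(prompt, safe=""))
    base = "claude-cli://open"
    return f"{base}?{'&'.join(params)}" if params else base


print(build_link(
    "Investigate the failed deploy of payments-api.\n"
    "Check recent commits to main and the last successful build.",
    repo="acme/payments",
))
```

This prints the `acme/payments` link shown earlier in this section. The sketch calls `quote` directly because `urlencode` writes spaces as `+` by default, while the links on this page use `%20`.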

### Choose between `cwd` and `repo`

Use `cwd` when everyone who clicks the link has the project at the same absolute path, such as a standardized devcontainer or VM image.

Use `repo` when the link is shared and each person clones to a different location. Claude Code resolves the slug to a local path as follows:

* Each time you run `claude` in a Git repository, Claude Code records that directory's path against the repository's GitHub `owner/name` slug, tracking clones and worktrees separately. `repo` opens whichever clone or worktree of that repository you most recently ran `claude` in.
* The link does not change which branch is checked out. The session opens in whatever state that directory is currently in.

The welcome header shows which path Claude Code picked, so you can confirm that the right clone opened.
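
The selection order can be sketched as a small function. This models the documented behavior only: the `Visit` record, its timestamps, the sample paths, and `resolve_workdir` are all hypothetical and do not reflect how Claude Code stores its history.

```python
from dataclasses import dataclass
from typing import List, Optional


@dataclass
class Visit:
    """Hypothetical record of the last `claude` run in one clone or worktree."""
    slug: str
    path: str
    last_run: int  # Larger values are more recent.


def resolve_workdir(visits: List[Visit], home: str, cwd: Optional[str] = None,
                    repo: Optional[str] = None) -> str:
    # cwd takes precedence over repo, even if the path does not exist.
    if cwd is not None:
        return cwd
    matches = [v for v in visits if v.slug == repo]
    if matches:
        # Use the clone or worktree where `claude` ran most recently.
        return max(matches, key=lambda v: v.last_run).path
    # No parameter, or no known clone: fall back to the home directory.
    return home


# Hypothetical history: one clone and one more recently used worktree.
history = [
    Visit("acme/payments", "/home/dev/payments", last_run=1),
    Visit("acme/payments", "/home/dev/payments-hotfix", last_run=2),
]
print(resolve_workdir(history, "/home/dev", repo="acme/payments"))
# /home/dev/payments-hotfix
```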

## Examples

The sections below show two common ways to use a deep link: as a Markdown link in a document and as a command in a script or shell alias.

### Embed a link in a runbook

A deep link in a runbook gives whoever is triaging a one-click way to start investigating in the right repository with a prepared prompt. The platform that renders the runbook must allow custom URL schemes. GitHub-rendered Markdown does not allow `claude-cli://`, so a deep link in a GitHub README, issue, or wiki shows only its label with no clickable link. See [the troubleshooting note](#the-link-renders-as-plain-text-instead-of-being-clickable) for a workaround.

The prompt is part of the URL, so it must be URL-encoded. To produce the encoded value, run your prompt text through `encodeURIComponent` in a browser console, or use any other URL encoder.

The example below adds an investigation entry point to an incident runbook for a service called `web-gateway`:

```markdown theme={null}
## High 5xx rate on web-gateway

1. Acknowledge the page in PagerDuty.
2. [Open Claude Code in the gateway repo](claude-cli://open?repo=acme/web-gateway&q=5xx%20rate%20is%20elevated%20on%20web-gateway.%20Check%20recent%20deploys%2C%20error%20logs%20from%20the%20last%2030%20minutes%2C%20and%20open%20incidents%20in%20Linear.)
3. Post initial findings in #incident.
```

To use this in your own runbook, replace `acme/web-gateway` with your service's repository slug. For the link in step 2 to work, each engineer's machine must have the [`claude-cli://` handler registered](#registration-and-supported-platforms), and the engineer must have run `claude` in their local clone or worktree.
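
If you maintain runbooks for many services, you could generate the Markdown link from a label, slug, and prompt. The sketch below uses a hypothetical `runbook_link` helper and assumes the label contains no square brackets.

```python
from urllib.parse import quote


def runbook_link(label: str, repo: str, prompt: str) -> str:
    """Hypothetical helper that returns a Markdown deep link."""
    # safe="" also encodes "(" and ")", so they cannot end the link early.
    encoded = quote(prompt, safe="")
    # Assumption: label has no "[" or "]" characters that would need escaping.
    return f"[{label}](claude-cli://open?repo={repo}&q={encoded})"


print(runbook_link(
    "Open Claude Code in the gateway repo",
    "acme/web-gateway",
    "5xx rate is elevated on web-gateway. Check recent deploys, error logs "
    "from the last 30 minutes, and open incidents in Linear.",
))
```

This prints the link used in step 2 of the runbook. Note that `encodeURIComponent` leaves parentheses unencoded, and an unbalanced `)` ends a Markdown link destination, so replace them with `%28` and `%29` if you encode the prompt that way.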

### Open a link from the shell

You can also open a deep link from a shell script, alias, or automation rather than by clicking it. Call your operating system's URL-opening command with the link as the argument. These commands rely on the handler that Claude Code [registers](#registration-and-supported-platforms) on the machine.

> [tab] macOS
>
> The built-in `open` command passes the URL to the registered `claude-cli://` handler:
>
> ```bash theme={null}
> open "claude-cli://open?repo=acme/payments&q=review%20open%20PRs"
> ```
>
> On success, a new terminal window opens with Claude Code running and the prompt pre-filled.

> [tab] Linux
>
> Most desktop environments provide `xdg-open`, which passes the URL to the registered handler:
>
> ```bash theme={null}
> xdg-open "claude-cli://open?repo=acme/payments&q=review%20open%20PRs"
> ```
>
> On success, a new terminal window opens with Claude Code running and the prompt pre-filled. If the shell reports that `xdg-open` isn't found, see [Troubleshooting](#xdg-open-is-not-found-on-linux).

> [tab] Windows
>
> In PowerShell, `Start-Process` passes the URL to the registered handler:
>
> ```powershell theme={null}
> Start-Process "claude-cli://open?repo=acme/payments&q=review%20open%20PRs"
> ```
>
> In `cmd.exe`, `start` treats its first quoted argument as a window title, so pass an empty title before the URL:
>
> ```cmd theme={null}
> start "" "claude-cli://open?repo=acme/payments&q=review%20open%20PRs"
> ```
>
> On success, a new terminal window opens with Claude Code running and the prompt pre-filled.
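
For automation that runs on more than one operating system, you can pick the opener at run time. This is a minimal sketch with hypothetical helper names. On Windows it swaps in Python's `os.startfile` for `Start-Process`, and it assumes any platform other than macOS and Windows provides `xdg-open`.

```python
import os
import subprocess
import sys
from typing import List


def opener_argv(url: str, platform: str) -> List[str]:
    """Hypothetical helper: the URL-opening command for macOS or Linux."""
    # Assumption: every non-macOS Unix platform uses xdg-open.
    return ["open" if platform == "darwin" else "xdg-open", url]


def open_link(url: str) -> None:
    """Hand the URL to the handler registered with the operating system."""
    if sys.platform == "win32":
        os.startfile(url)  # Windows only; stands in for Start-Process.
    else:
        # An argument list bypasses the shell, so "&" in the URL needs no quoting.
        subprocess.run(opener_argv(url, sys.platform), check=True)
```

Call it as `open_link("claude-cli://open?repo=acme/payments&q=review%20open%20PRs")`.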

## Registration and supported platforms

Claude Code registers the `claude-cli://` handler with your operating system on macOS, Linux, and Windows when you do either of these:

* Send anything to an interactive `claude` session, such as a message or `/help`. Starting one and sending nothing doesn't register the handler.
* Start Claude Code in [agent view](/docs/en/agent-view), such as with `claude agents`, in a folder you've [trusted](/docs/en/permissions#project-allow-rules-and-workspace-trust).

Registration writes to user-level locations only:

| Platform | Handler location |
| - | - |
| macOS | `~/Applications/Claude Code URL Handler.app` |
| Linux | `claude-code-url-handler.desktop` under `$XDG_DATA_HOME/applications`, defaulting to `~/.local/share/applications` |
| Windows | `HKEY_CURRENT_USER\Software\Classes\claude-cli` |
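
To see whether a machine has registered the handler, you can look for it in these locations. The sketch below uses hypothetical helper names and assumes that the entry existing means registration happened; it does not confirm that the handler works.

```python
import os
import sys
from pathlib import Path
from typing import Mapping


def handler_path(platform: str, home: Path, env: Mapping[str, str]) -> Path:
    """Hypothetical helper: the handler's location on macOS or Linux."""
    if platform == "darwin":
        return home / "Applications" / "Claude Code URL Handler.app"
    # Fall back to ~/.local/share when XDG_DATA_HOME is unset or empty.
    data_home = env.get("XDG_DATA_HOME") or home / ".local" / "share"
    return Path(data_home) / "applications" / "claude-code-url-handler.desktop"


def handler_registered() -> bool:
    # Assumption: the entry existing is treated as "registered".
    if sys.platform == "win32":
        import winreg  # Available on Windows only.
        try:
            with winreg.OpenKey(winreg.HKEY_CURRENT_USER,
                                r"Software\Classes\claude-cli"):
                return True
        except FileNotFoundError:
            return False
    return handler_path(sys.platform, Path.home(), os.environ).exists()


print("handler registered:", handler_registered())
```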

The handler launches Claude Code in a detected terminal emulator:

* On macOS, Claude Code remembers the terminal from your most recent interactive session and reuses it, supporting iTerm2, Ghostty, kitty, Alacritty, WezTerm, and Terminal.app.
* On Linux, it honors the `$TERMINAL` environment variable, then `x-terminal-emulator`, then a list of common emulators.
* On Windows, it prefers Windows Terminal, then PowerShell, then `cmd.exe`.

To prevent registration entirely, set [`disableDeepLinkRegistration`](/docs/en/settings-reference#disabledeeplinkregistration) to `"disable"` in `settings.json`. To enforce this across an organization so users cannot re-enable it, set it in [managed settings](/docs/en/server-managed-settings) instead. Claude Code's `disableDeepLinkRegistration` setting covers `claude-cli://` links only.
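
If you script machine setup, you could add the setting without overwriting the rest of the file. This sketch uses a hypothetical `disable_registration` helper and assumes the key sits at the top level of `settings.json`; check the settings reference linked above before relying on it.

```python
import json
from pathlib import Path


def disable_registration(settings_path: Path) -> None:
    """Hypothetical helper: set the key while keeping existing settings."""
    settings = {}
    if settings_path.exists():
        settings = json.loads(settings_path.read_text(encoding="utf-8"))
    # Assumption: disableDeepLinkRegistration is a top-level key.
    settings["disableDeepLinkRegistration"] = "disable"
    settings_path.parent.mkdir(parents=True, exist_ok=True)
    settings_path.write_text(json.dumps(settings, indent=2) + "\n", encoding="utf-8")
```

Pass the path of the `settings.json` file you want to change.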

## Open a VS Code tab instead of a terminal

The VS Code extension registers its own handler at `vscode://anthropic.claude-code/open`, which opens a Claude Code editor tab rather than a terminal window. See [Open a Claude Code tab from other tools](/docs/en/vs-code-settings#launch-a-vs-code-tab-from-other-tools) for that URL's parameters.

## Open a Claude Desktop session on an SSH connection

Claude Desktop handles its own `claude://` links. To open a Desktop session on a remote machine over SSH, see [Share links that open an SSH session](/docs/en/desktop-ssh-admin#open-an-ssh-session-from-a-link).

## Open a session in the Claude mobile app

To open the new-session page in the Claude app on iOS or Android, see [Start a session from a link](/docs/en/mobile#start-a-session-from-a-link).

## Troubleshooting

### Clicking the link does nothing

The handler likely isn't registered yet. In an interactive session, registration happens when you send something, not when the session starts. Start an interactive `claude` session on that machine, send any prompt, exit, and try the link again. If you are on Linux without a desktop environment, `xdg-open` may have nothing to dispatch to.

### xdg-open is not found on Linux

The `xdg-open` command is part of the `xdg-utils` package, which minimal server images, containers, and WSL distributions often leave out. Install `xdg-utils` with your distribution's package manager, for example `sudo apt install xdg-utils`, then run the command again. If the command then runs but nothing opens, `xdg-open` may have no desktop environment to dispatch to; see [Clicking the link does nothing](#clicking-the-link-does-nothing).

### The link renders as plain text instead of being clickable

Some Markdown renderers only allow `http` and `https` links and strip other URL schemes. GitHub does this in READMEs, issues, pull requests, and wikis: `[label](claude-cli://...)` renders as `label`, with no link and the URL removed. On these platforms, put the deep link in a code block so readers can see the URL and paste it into their browser's address bar.
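
If one script publishes the same link to several platforms, it can choose the form per destination. In this sketch, `render_deep_link` and its `allows_custom_schemes` flag are hypothetical, and you are assumed to know which platforms strip custom schemes.

```python
FENCE = "`" * 3  # A Markdown code fence.


def render_deep_link(label: str, url: str, allows_custom_schemes: bool) -> str:
    """Hypothetical helper: a clickable link, or a copyable code block."""
    # Assumption: the caller knows whether the platform keeps custom schemes.
    if allows_custom_schemes:
        return f"[{label}]({url})"
    # A code block keeps the URL visible so readers can copy and paste it.
    return f"{label}:\n\n{FENCE}text\n{url}\n{FENCE}"


print(render_deep_link("Review open PRs",
                       "claude-cli://open?repo=acme/payments&q=review%20open%20PRs",
                       allows_custom_schemes=False))
```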

### The session opens in my home directory instead of the repo

The `repo` parameter only resolves to clones Claude Code has already seen. Run `claude` inside the clone once so Claude Code records its path, or switch the link to use `cwd` with an absolute path.

### The link opens the wrong terminal

* On macOS, start `claude` in your preferred terminal once, and the next deep link will use it.
* On Linux, set the `$TERMINAL` environment variable to your preferred emulator's command name.
* On Windows, the order is fixed: install Windows Terminal if you want links to open there instead of a PowerShell or `cmd.exe` window.

## Learn more

These pages cover related ways to launch or extend Claude Code sessions:

* [Skills](/docs/en/skills): store a long runbook prompt as a `/skill` in the repo so the deep link's `q` parameter only has to name it
* [Non-interactive mode](/docs/en/headless): run Claude from a script and capture the output without opening a terminal