# Desktop application
Source: https://code.claude.com/docs/en/desktop

Reference for the Code tab in Claude Desktop: parallel sessions, diff review, app previews, computer use, connectors, and enterprise configuration.

In the Claude Desktop app, Claude Code is the **Code** tab. The app also has chat and [Cowork](https://claude.com/product/cowork), which handles longer agentic work. This page is the reference for the Code tab.

* [Download for macOS](https://claude.ai/claude-code/desktop-download?platform=mac\&utm_source=claude_code\&utm_medium=docs): universal build for Intel and Apple Silicon
* [Download for Windows](https://claude.ai/claude-code/desktop-download?platform=win\&utm_source=claude_code\&utm_medium=docs): for x64 processors, and ARM64 on Windows 11
* [Get Claude for Linux (beta)](/docs/en/desktop-linux): apt or .deb for Ubuntu and Debian

To install on Windows 10 with an ARM64 processor, download the [ARM64 installer](https://claude.ai/claude-code/desktop-download?platform=win-arm64\&utm_source=claude_code\&utm_medium=docs). On Linux, install with apt; see [Claude Desktop on Linux](/docs/en/desktop-linux).

After installing, launch Claude, sign in, and click the **Code** tab. For a walkthrough of your first session, see the [Get started guide](/docs/en/desktop-quickstart).

In the Code tab, each conversation is a **session** with its own chat history. The sidebar lists your sessions and lets you run several in parallel. Within a session you can:

* [Review and comment on diffs](#review-changes-with-diff-view), then [watch the resulting PR through CI](#monitor-pull-request-status)
* [Preview your running app](#preview-your-app) in the Browser pane while Claude verifies its own changes, and [open external sites](#browse-external-sites) alongside it
* Watch Claude [run and test your iOS app](/docs/en/desktop-ios-simulator) in the iOS Simulator pane
* [Arrange panes](#arrange-your-workspace) for the chat, diff, browser, terminal, and file editor side by side
* Ask a [side question](#ask-a-side-question-without-derailing-the-session) that uses the session's context without derailing it
* Let Claude [check on, message, or archive your other sessions](#work-across-sessions)
* [Connect external tools](#connect-external-tools) like GitHub, Slack, and Linear
* Let Claude [open apps and control your screen](#let-claude-use-your-computer)
* Run on your machine, in the [cloud](#run-long-running-tasks-in-the-cloud), or over [SSH](#ssh-sessions)

For [scheduled recurring work](/docs/en/desktop-scheduled-tasks), [keyboard shortcuts](#keyboard-shortcuts), or [sending tasks from your phone](/docs/en/mobile), see the linked pages and sections. If you already use the terminal-based CLI, see the [CLI comparison](#coming-from-the-cli) for what carries over.

## Start a session

Before you send your first message, choose the environment, project folder, and model in the row under the prompt box, and choose a permission mode:

* **Environment**: use the environment selector to choose where Claude runs. See [environment configuration](#environment-configuration).
  * If a new session shows the environment above the prompt box instead of under it, follow the [earlier layout's steps](#check-which-layout-you-have).
  * If the prompt box is in the middle of the window, follow the [centered prompt box steps](#start-a-session-from-a-centered-prompt-box).
* **Project folder**: click the project folder control, next to the environment selector, to choose the folder Claude works in.
  * **Cloud session**: select [repositories](#run-long-running-tasks-in-the-cloud) instead of a folder.
  * **[Saved local or SSH environment](#create-a-saved-environment)**: the environment already has its folders. To change the folders, [edit the environment](#use-edit-or-remove-a-saved-environment).
* **Permission mode**: use the [mode selector](#choose-a-permission-mode) in the row, or the **Permission mode** option in the prompt box's **+** menu, to choose how much autonomy Claude has. You can change the permission mode during the session.
* **Model**: pick a [model](/docs/en/model-config#available-models) from the model picker toward the right end of the row. You can change the model during the session.

Type your task and press **Enter** to start.

### Start a session from a centered prompt box

If a new session shows the prompt box in the middle of the window, choose your folder and where Claude runs with the menus under the prompt box:

* **Project folder**: open the folder menu, the first control, then select a recent folder or the **Open a folder** option. Repositories for cloud sessions are in the **Repositories** submenu, and saved environments are in the **Environments** submenu.
* **Where Claude runs**: open the **Runs on** menu, the second control, then select **Local** or **Cloud**.
  * SSH connections and WSL distributions are in the **Other machines** submenu.
  * If you selected one folder and it's a local Git repository, the **Branch** option and **Worktree** switch are at the bottom of the **Runs on** menu.
* **Hidden Runs on menu**: if the **Runs on** menu is hidden, open the folder menu and switch away from the environment you selected to bring it back:
  * **On your computer or in the cloud**: select **Open a folder** and choose a folder
  * **On an SSH machine or WSL distribution**: select its name under **Environments > Other machines**

## Work with code

Give Claude the right context, control how much it does on its own, and review what it changed.

### Use the prompt box

Type what you want Claude to do and press **Enter** to send. Claude reads your project files, makes changes, and runs commands based on your [permission mode](#choose-a-permission-mode). You can redirect Claude at any point: click the stop button to interrupt immediately, or type a correction and press **Enter** to send it without stopping the running action. Claude reads the correction as soon as the current action completes and adjusts before its next step.

Click the **+** button next to the prompt box for file attachments, [skills](#use-skills), [connectors](#connect-external-tools), and [plugins](#install-plugins).

### Talk to Claude in a voice call

To start a voice call, click the **Talk to Claude** button if you see it in the prompt box. Claude answers out loud and passes your requests to the session. Answer permission prompts and plan approvals on screen. To hang up, click **End call**.

The **Talk to Claude** button has this icon:

![Talk to Claude icon: five vertical bars, tallest in the middle](https://mintcdn.com/claude-code/4KnY2PXVwLx7T7zv/images/voice-call-icon.svg?fit=max\&auto=format\&n=4KnY2PXVwLx7T7zv\&q=85\&s=43f4ee93a8165ece34f8b98e1d32860c)

Voice calls are in public beta on Pro, Max, Ultra, and Team plans. If you see the same button in a cloud session at [claude.ai/code](https://claude.ai/code), it starts a call there too.

### Accept a suggested prompt

After Claude replies, the Code tab can show a suggested next prompt as gray text in the empty prompt box. Claude Code [generates each suggestion](/docs/en/interactive-mode#prompt-suggestions) from your conversation with a short background request that counts toward your plan's usage limits or your API costs.

* **Use the suggestion**: press **Tab** or **Right arrow** to place it in the prompt box, edit it if you want, then press **Enter** to send it. Pressing **Enter** before you accept the suggestion doesn't send it.
* **Write your own prompt**: start typing. The suggestion shows only while the prompt box is empty and has no attached files.

To stop suggestions in local, SSH, and WSL sessions, turn off the **Prompt suggestions** toggle in **Settings > Code** or **Settings > Claude Code**. Each session stops showing them the next time it starts.

### Add files and context to prompts

To give Claude a file, @mention it or attach it in the prompt box:

* **@mention files**: type `@` followed by a filename to add a file to the conversation context.
  * **In a cloud session**: `@` can list files only after you send your first message. If `@` lists none, send your first message without the file, then @mention the file in your next message.
* **Attach files**: attach images, PDFs, and other files to your prompt from the **+** button next to the prompt box, or drag and drop files directly into the prompt. This is useful for sharing screenshots of bugs, design mockups, or reference documents.
  * **In a [WSL session](/docs/en/desktop-wsl)**: if the **+** menu shows **Add image** instead of **Add files or photos**, you can attach only images. To give Claude any other file from the session's folder, @mention it.

### Choose a permission mode

Permission modes control whether Claude asks before editing files, running commands, or both. To approve changes yourself, switch to Manual.

You can switch permission modes from whichever of these controls you see:

* The mode selector in the row under the prompt box
* The **Permission mode** option in the prompt box's **+** menu

To set a default permission mode for new local sessions, add `permissions.defaultMode` to your [settings file](/docs/en/settings#where-settings-live).
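
For example, a minimal sketch of a settings file that makes Accept edits the default, assuming the file has no other keys yet. The value is the mode's settings key, here `acceptEdits`, not its label in the mode selector:

```json
{
  "permissions": {
    "defaultMode": "acceptEdits"
  }
}
```

If the file already has a `permissions` object, add `defaultMode` to that object instead of creating a second one.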

A mode you pick in a local session is remembered per folder and outranks a `defaultMode` in the project's `.claude/` settings. A new local session can still start in a `defaultMode` from `~/.claude/settings.json` or managed settings, so check the permission mode before your first message. If you pick Plan, it applies only to the current session.

| Mode | Settings key | Behavior |
| - | - | - |
| **Manual** | `default` | Claude asks before editing files or running commands. You see a diff and can accept or reject each change. |
| **Accept edits** | `acceptEdits` | Claude auto-accepts file edits and common filesystem commands like `mkdir`, `touch`, and `mv`. Outside a cloud session, it still asks before running other terminal commands that aren't read-only. Use this when you trust file changes and want faster iteration. |
| **Plan** | `plan` | Claude reads files and runs commands to explore, then proposes a plan before starting the work. Good for complex tasks where you want to review the approach first. |
| **Auto** | `auto` | Claude runs without routine permission prompts. A background classifier checks that actions such as most shell commands and network requests align with your request before they run. If the **Auto** option is grayed out or missing in the mode selector, see [Auto mode availability](#auto-mode-availability). |
| **Bypass permissions** | `bypassPermissions` | Claude skips most permission prompts. Checks can still stop [actions no mode auto-approves](/docs/en/permission-modes#actions-no-mode-auto-approves) and desktop actions such as deleting a session, though they don't stop [archiving one](#work-across-sessions). Equivalent to `--dangerously-skip-permissions`. On Pro, Max, and Ultra plans, enable "Allow bypass permissions mode" in **Settings > Code** or **Settings > Claude Code**. On Team and Enterprise plans, organization policy controls it. Use this mode only in sandboxed containers or VMs. |

The mode selector lists [`dontAsk` mode](/docs/en/permission-modes#allow-only-pre-approved-tools-with-dontask-mode) for a new local, SSH, or WSL session when you set the `permissions.defaultMode` key to `dontAsk` in one of these places:

* [Server-managed settings](/docs/en/server-managed-settings)
* [Your computer's managed settings](/docs/en/managed-settings#where-each-mechanism-stores-the-policy). On Windows, [keep WSL sessions on](/docs/en/admin-setup#wsl-sessions-in-claude-code-desktop) before you add a managed settings file.
* `~/.claude/settings.json`, for a local session

`dontAsk` requires Claude Desktop v18.57950.0 or later in a WSL session, and v5.11492.0 or later with a [third-party provider](/docs/en/third-party-integrations).
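
As a sketch, a `~/.claude/settings.json` like this one would list `dontAsk` for new local sessions. The `allow` list and its `Bash(npm test)` rule are assumptions added for illustration, so replace them with the tools you want to pre-approve:

```json
{
  "permissions": {
    "defaultMode": "dontAsk",
    "allow": ["Bash(npm test)"]
  }
}
```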

> [!TIP]
>
> Start complex tasks in Plan so Claude maps out an approach before making changes. Once you approve the plan, switch to Accept edits or Manual to execute it. See [plan mode](/docs/en/permission-modes#analyze-before-you-edit-with-plan-mode) for more on this workflow.

Cloud sessions support Accept edits, Plan, and Auto. In most cloud sessions, Accept edits mode lets Claude run most shell commands and make most file edits without asking. Bypass permissions isn't available in cloud sessions, including sessions in a [self-hosted environment](/docs/en/self-hosted-environments).

Enterprise admins can restrict which permission modes are available. See [enterprise configuration](#enterprise-configuration) for details.

#### Auto mode availability

Auto mode is available to all users on the Anthropic API and requires Claude Opus 4.6 or later, Sonnet 4.6 or later, Haiku 5.5, or a [Fable model](/docs/en/model-config#work-with-fable). Organization administrators can turn auto mode off with the `disableAutoMode` key in [managed settings](#managed-settings).
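
A minimal managed settings sketch that turns auto mode off might look like this. The `"disable"` value and the key's top-level placement are assumptions, so confirm both in the managed settings reference before you deploy it:

```json
{
  "disableAutoMode": "disable"
}
```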

With a [third-party provider](/docs/en/third-party-integrations) such as Amazon Bedrock, Microsoft Foundry, or Google Cloud's Agent Platform (formerly Vertex AI), auto mode is available for the same models. On those providers, Opus 4.6 and Sonnet 4.6 also require Claude Desktop v6.28899.2 or later. If the **Auto** option is grayed out with `Not available for the selected model` while Opus 4.6 or Sonnet 4.6 is selected, [check your version](#check-your-version) and update Desktop.

### Preview your app

Claude can start a dev server and open it in the Browser pane to verify its changes. This works for frontend web apps as well as backend servers: Claude can test API endpoints, view server logs, and iterate on issues it finds. You can ask Claude to preview at any time.

In a local session, click a link to an HTML, PDF, or video file in Claude's reply to open it in the Browser pane. In an SSH or WSL session, you can [preview an HTML file](#preview-html-files-in-ssh-and-wsl-sessions).

> [!NOTE]
>
> In an [SSH session](#ssh-sessions), Claude doesn't have the Browser pane's tools, so it can't open your app in the pane or [auto-verify](#auto-verify-changes) its changes. The pane's **Dev servers** menu and your [configured preview servers](#configure-preview-servers) aren't available either. To look at the app yourself, start its server on the remote machine, then [forward its port to your computer](/docs/en/desktop-ssh-troubleshooting#reach-a-port-on-the-remote-machine).

If the Browser pane isn't open after Claude starts a server in a local session, click **Open** on the server's card in the chat.

From the Browser pane, you can:

* Interact with your running app directly
* Watch Claude verify its own changes: it takes screenshots, inspects the DOM, clicks elements, fills forms, and fixes issues it finds
* Start or stop servers, or stop them all at once, from the **Dev servers** menu in the Browser pane's header
* Use **Keep cookies** in the Browser pane's **⋯** menu to choose whether the Browser keeps cookies after you quit Desktop. In an SSH session, you lose the cookies whichever option you choose.

Claude creates the initial server configuration based on your project. If your app uses a custom dev command, edit `.claude/launch.json` to match your setup. See [Configure preview servers](#configure-preview-servers) for the full reference.
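
As a rough sketch, a `.claude/launch.json` for an app with a custom dev command might look like this. The field names and `version` value are assumptions to check against the file Claude generates, and the `web` name, `dev:web` script, and port `5173` are hypothetical:

```json
{
  "version": "0.0.1",
  "configurations": [
    {
      "name": "web",
      "runtimeExecutable": "npm",
      "runtimeArgs": ["run", "dev:web"],
      "port": 5173
    }
  ]
}
```

Under those assumptions, the entry runs `npm run dev:web` and expects the server to listen on port 5173.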

To clear the Browser's saved data, select **Clear browsing data** in the Browser pane's **⋯** menu. To turn **Let Claude use the built-in browser** on or off, go to **Settings > Code** or **Settings > Claude Code**.

#### Preview HTML files in SSH and WSL sessions

In an [SSH](#ssh-sessions) or [WSL](/docs/en/desktop-wsl) session, click a link to an HTML file in Claude's reply to preview the file in the Browser pane. If charts or tables in the preview stay empty, the notice above it tells you why:

* **The notice says that scripts don't run**: before Claude Desktop v4.23118.0, these previews didn't run scripts, so update Desktop and open the file again. If Desktop is up to date and the notice stays, restart Desktop. If it still stays, scripts may be [off for your organization](#turn-off-scripts-in-ssh-and-wsl-previews-for-your-organization), so ask your administrator.
* **The notice says nothing about scripts**: for example, it reads `Parts may be missing here`. Scripts written in the file run, but a chart that loads its library from the web stays empty. If the notice has an **Export** button, select it and open the saved file in your browser, where content from the web loads.

If you closed the notice, open the file again to bring it back.

#### Turn off scripts in SSH and WSL previews for your organization

To keep [HTML previews in SSH and WSL sessions](#preview-html-files-in-ssh-and-wsl-sessions) from running scripts in the Browser pane and the [**Files** pane](#open-and-edit-files), set the [`disableRemotePreviewScripts` managed setting](#managed-settings) to `true`. Users can still browse external sites. The setting requires Claude Desktop v5.1231.0 or later for the Browser pane, and v7.37095.0 or later for the file pane.

> [!NOTE]
>
> To stop scripts in the Browser pane's HTML previews on versions before v5.1231.0, update Desktop, or also set `disableBrowserExternalNavigation` to `true`. Users then [can't browse external sites](#restrict-external-browsing-for-your-organization) on any computer that receives `disableBrowserExternalNavigation`. Before you set `disableBrowserExternalNavigation`, check [how it affects Cowork and chat](#external-browsing-settings-also-apply-to-cowork-and-chat). For the file pane, both keys require v7.37095.0 or later, so update Desktop.

Set each key in your [server-managed settings](/docs/en/server-managed-settings), or in a [Claude Code MDM policy or managed settings file](/docs/en/managed-settings#where-each-mechanism-stores-the-policy) on the computer that runs Desktop. Desktop doesn't read these keys from the remote machine, the WSL distribution, a [`policyHelper`](/docs/en/settings-reference#policyhelper), or [Desktop's own policies](#device-management-policies). With a [third-party provider](/docs/en/third-party-integrations), use the MDM policy or the file.
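
For example, a minimal sketch for an organization where some computers still run a version before v5.1231.0, assuming both keys go at the top level of the settings object:

```json
{
  "disableRemotePreviewScripts": true,
  "disableBrowserExternalNavigation": true
}
```

Write each value as the JSON Boolean `true`, not the string `"true"`. If every computer runs v5.1231.0 or later, leave out the second key so that users can keep browsing external sites.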

> [!WARNING]
>
> If the computer that runs Desktop receives no Claude Code managed settings yet, also set [`parentSettingsBehavior`](/docs/en/settings-reference#parentsettingsbehavior) to `"merge"` in the managed settings that you create. Desktop passes its own policy to Claude Code, and without `"merge"`, Claude Code [ignores that policy](/docs/en/managed-settings#let-an-embedding-host-add-policy) once the computer has managed settings. On Windows, if you create a managed settings file, users also lose WSL sessions until you [allow them](/docs/en/admin-setup#wsl-sessions-in-claude-code-desktop).
>
> If the computer already receives Claude Code managed settings, add the setting to those, and leave `parentSettingsBehavior` as it is there. On a computer with more than one MDM policy or managed settings file, use the [highest-ranked one](/docs/en/managed-settings#how-claude-code-combines-managed-sources).
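
For a computer that receives no Claude Code managed settings yet, the new managed settings might look like this sketch, assuming both keys go at the top level:

```json
{
  "parentSettingsBehavior": "merge",
  "disableRemotePreviewScripts": true
}
```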

Then have users restart Desktop to make sure that the setting applies, and tell them what to expect:

* **SSH and WSL files they open in the Browser pane**: the preview doesn't run scripts, so charts and tables that scripts draw stay empty
* **Browser pane previews that are running scripts**: these previews close if Desktop picks up the setting before the restart. Users see a message that starts `This preview closed because scripts are turned off for previews.`
* **SSH and WSL files they open in the file pane**: an HTML file shows as code in place of its preview. Users see `HTML preview isn’t available here, so this file is shown as code.`
* **Files they export**: if a user [exports a file](#preview-html-files-in-ssh-and-wsl-sessions) and opens it in a browser, its scripts run there, with or without this setting

##### Check a computer for scripts that still run

After the restart, start from an SSH or WSL session on that computer and [open any HTML file](#preview-html-files-in-ssh-and-wsl-sessions) in the Browser pane. If the notice above the preview says nothing about scripts, scripts still run there. Check [Desktop's version](#check-your-version), check where you put the key, and confirm that its value is the JSON Boolean `true`.

Then [select **Files**](#arrange-your-workspace) and open the same file from the file tree. With scripts off, after a few seconds the pane offers no **Preview** (an eye icon) for the file. If the pane shows the page or still offers **Preview**, scripts still run there. Make the same checks; for the file pane, [Desktop's version](#check-your-version) must be v7.37095.0 or later.

### Browse external sites

The Browser pane is a tabbed browser, so you can open documentation, issue trackers, or any other site next to your running app. To open the Browser, press **Cmd+Shift+B** on macOS or **Ctrl+Shift+B** on Windows, or [select **Browser**](#arrange-your-workspace). You can sign in to sites in the pane, including popup sign-in flows such as Google OAuth.

The first time you click an external link in the chat, a dialog asks whether links open in the Browser pane or in your default browser. To change your choice later, use **Open links in built-in browser** in the Browser pane's **⋯** menu. If it isn't there, open **More settings** in that menu. **Cmd**-click on macOS or **Ctrl**-click on Windows opens a link in your default browser directly.

Claude can read and interact with external pages using the same tools it uses to [verify your app](#preview-your-app), with two additional safety checks:

* When [auto mode is available](#auto-mode-availability) for the session, its safety classifiers review Claude's write actions on external pages, such as typing. The review applies in every permission mode, though Claude Code v2.1.345 or later [can skip it in Bypass permissions mode](/docs/en/permission-modes#skip-all-checks-with-bypasspermissions-mode). A flagged action is blocked, or needs your approval after [repeated blocks](/docs/en/permission-modes#when-auto-mode-falls-back).
* A permission card can ask you to approve a new site before Claude uses it.

#### Approve Claude's actions on a site

Outside Auto and Bypass permissions modes, a permission card appears before Claude uses an external site you haven't approved. Choose the **Deny** option or an allow option. A card shows up to two of these allow options:

* **Allow once**: approves the page Claude is on or opening in a Browser pane tab, until the tab reloads or loads another page
* **Allow for this session**: approves that site in this session for up to 24 hours, ending sooner if you quit the app or archive the session
* **Always allow**: saves the approval for that site on your device, and you can revoke it in Settings

Each site needs its own approval. Your local dev servers and project files don't need approval.

On financial, high-risk, and internal company sites, Claude might ask for your approval even in Auto and Bypass permissions modes, sometimes for each action.

Even on an approved site, Claude won't purchase items, create accounts, or bypass CAPTCHAs without your input. Browsing in the Browser pane uses the same safety model as the [Claude in Chrome extension](/docs/en/chrome). See [Using Claude in Chrome safely](https://support.claude.com/en/articles/12902428-using-claude-in-chrome-safely) for how Claude handles sensitive sites and risky actions.

#### Choose between the Browser and the Chrome extension

The Browser pane uses a browser profile separate from your personal browser. Use it for building and testing your app and for sites that don't need your identity. When you want Claude to act as you in your logged-in sessions, use the [Claude in Chrome extension](/docs/en/chrome) instead, which shares your browser's login state.

#### Restrict external browsing for your organization

The Browser follows the same [site allowlist and blocklist controls](https://support.claude.com/en/articles/13065128-claude-in-chrome-admin-controls) as the Claude in Chrome extension. If your organization already configured those lists for the extension, the Browser respects them automatically. Administrators can also turn off Claude's tools on external pages with the [`browserExternalPageTools` managed setting](#managed-settings). With tools disabled, users can still visit external sites; Claude's tools can't read or act on them.
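
A minimal sketch that turns off Claude's tools on external pages while leaving those pages open to users, assuming the key goes at the top level of your managed settings:

```json
{
  "browserExternalPageTools": "disabled"
}
```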

To turn off external browsing entirely, set the [`disableBrowserExternalNavigation` managed setting](#managed-settings) to `true`. This blocks all external navigation in the Browser, including sites on your organization's allowlist. Localhost dev servers and file previews keep working, but [HTML previews in SSH and WSL sessions](#turn-off-scripts-in-ssh-and-wsl-previews-for-your-organization) don't run scripts. Use `browserExternalPageTools` to let users keep browsing external sites without Claude's tools, and `disableBrowserExternalNavigation` to block external sites for both users and Claude.
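
To block external sites for everyone, the managed settings might look like this sketch, assuming the key goes at the top level. This key takes a JSON Boolean, whereas `browserExternalPageTools` takes the string `"disabled"`:

```json
{
  "disableBrowserExternalNavigation": true
}
```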

#### External browsing settings also apply to Cowork and chat

If you set `browserExternalPageTools` or `disableBrowserExternalNavigation`, you also restrict the built-in browser in the Desktop app's [Cowork](https://claude.com/docs/cowork/overview) and chat, because it's the same browser as the Code tab's Browser pane.

Each setting restricts more in Cowork and chat than in the Code tab:

* **`browserExternalPageTools` set to `"disabled"`**: Claude's tools can't open, read, or act on pages in the built-in browser, including localhost pages. Users can still browse in it themselves.
* **`disableBrowserExternalNavigation` set to `true`**: the built-in browser is off for users and Claude, including for localhost pages.

The [Claude in Chrome extension](/docs/en/chrome) stays on when you set either key. To restrict the extension, use the [Claude in Chrome admin controls](https://support.claude.com/en/articles/13065128-claude-in-chrome-admin-controls).

### Review changes with diff view

After Claude makes changes to your code, the diff view lets you review modifications file by file before creating a pull request. To open the diff view, click the line counts, such as `+12 -1`, in the **Changes** card of the [session details panel](#see-session-details), or [select **Changes**](#arrange-your-workspace). A cloud session's diff against the base branch can [leave out changes that aren't pushed yet](/docs/en/claude-code-on-the-web#troubleshoot-a-missing-file-in-the-diff-view).

To comment on specific lines, hover over a line and click the **+** that appears beside its line number to open a comment box. Type your feedback and press **Enter** to add the comment. After adding comments to multiple lines, submit all comments at once:

* **macOS**: press **Cmd+Enter**
* **Windows**: press **Ctrl+Enter**

Claude reads your comments and makes the requested changes, which appear as a new diff you can review.

### Review your code

To have Claude review your changes before you commit, enter `/code-review` in the [prompt box](#use-the-prompt-box). The findings arrive in the conversation when the review completes.

In local, [SSH](#ssh-sessions), and [WSL](/docs/en/desktop-wsl) sessions, the findings appear as a **Code review** card, grouped by file. Use the card to act on them:

* Click **Walk through in changes** to open the diff view and step through the findings one at a time. A finding in the current diff appears at its line, where you can click **Fix this one** or dismiss it.
* Click **Apply fixes** to ask Claude to fix the findings that are still open.

In any session, you can also ask Claude in the prompt box to fix what the review found. For what `/code-review` looks for and the arguments it takes, see [Review locally with `/code-review`](/docs/en/code-review-local).

### Monitor pull request status

After you open a pull request, it appears in the **Changes** card of the [session details panel](#see-session-details) with the status of its CI checks. To have Claude fix failing checks, turn on **Auto-fix**. To have GitHub merge the pull request, turn on **Merge when ready**. Open the **⋯** menu beside the pull request's title:

* **Auto-fix**: Claude fixes failing checks. In a local, SSH, or WSL session, Claude also addresses new review comments that someone other than you leaves. The comment's author must have push access to the repository or be a GitHub App.
* **Merge when ready**: turns on GitHub's auto-merge for the PR. In a local, SSH, or WSL session, Desktop requests a squash merge unless the repository disallows squash merging or the base branch uses a merge queue.
  * **In SSH and WSL sessions**: you can turn on **Merge when ready** for pull requests on github.com that list your account as the author. For any other pull request, turn on auto-merge on GitHub.
  * **If the repository doesn't allow auto-merge**: **Merge when ready** doesn't turn on, so first enable auto-merge in your [GitHub repository settings](https://docs.github.com/en/repositories/configuring-branches-and-merges-in-your-repository/configuring-pull-request-merges/managing-auto-merge-for-pull-requests-in-your-repository).
* **[Earlier layout](#check-which-layout-you-have)**: once the session has a pull request, click **CI** on its status bar.

To archive the session automatically once the PR merges or closes, turn on [auto-archive](#archive-a-session) in **Settings > Code** or **Settings > Claude Code**.

> [!NOTE]
>
> PR monitoring requires the [GitHub CLI (`gh`)](https://cli.github.com/) to be installed and authenticated on your machine.
>
> In an [SSH session](#ssh-sessions), set up `git` and `gh` on the remote machine before you click **Create PR**, because Claude pushes the branch and runs `gh pr create` there. On the remote machine, check that `git push` works and that `gh auth status` reports that you are logged in.

## Arrange your workspace

The Code tab is built around panes you can arrange in any layout: chat, diff, browser, terminal, file, plan, tasks, and subagent, along with the [iOS Simulator](/docs/en/desktop-ios-simulator) on macOS. Drag a pane by its tab or the handle at its top to reposition it, or drag a pane edge to resize it. Press **Cmd+\\** on macOS or **Ctrl+\\** on Windows to close the focused pane.

To open another pane, hover over the icons at the top of the session to see each button's name, such as **Terminal** or **Show side panel**. Then follow the steps for the buttons you have:

* **Show side panel** or **Hide side panel**: show the panel if it's hidden, then pick a pane from the panel's list or **+** menu.
* **Terminal**, **Changes** for the diff view, **Browser**, and **Files**: click the pane's button. If you don't see the button, select the pane from **View options** or **More > View options** in the **⋯** menu after the session title.

To open **Background tasks** or **Plan** once the session has something to show in it, select it from the side panel or from **View options** or **More > View options**.

To work across screens, pop a pane such as the diff or terminal out into its own window, and dock it back when you're done. Claude keeps working in the main window.

> [!NOTE]
>
> The pane layout, terminal, file editor, and view modes in this section require Claude Desktop v1.2581.0 or later. Open **Claude > Check for Updates…** on macOS or **Help > Check for Updates…** on Windows to update. For a Microsoft Store install, update in the Store.

### See session details

The session details panel is a set of cards beside the chat that show where the session runs, what it changed, and what it's running. The panel appears after you start a session, while the chat is wide enough for it.

#### View or edit instructions and memory

In a local session, if the panel's **Environment** card shows **Instructions** and **Memory**, you can view and edit the folder's [`CLAUDE.md`](/docs/en/memory#claude-md-files) and the [auto memory](/docs/en/memory#auto-memory) saved on your computer:

* **Requirements**: a Pro, Max, Ultra, Team, or Enterprise plan and Claude Desktop [v18.19841.0 or later](#check-your-version)
* **Open them**: click **Instructions** or **Memory**, or open [**Edit environment**](#use-edit-or-remove-a-saved-environment) for a saved local environment
* **Start from a draft**: if **Instructions** is empty, click **Draft for me** to have Claude suggest instructions from the folder's files

In an SSH or WSL session, if the **Environment** card shows **Instructions** and **Memory**, you can view both. If either is view-only, ask Claude to change it.

#### Hide or show the session details panel

To hide or show the panel, click **Hide session rail** or **Show session rail** in the session's title bar, or under **View options** in the bar's **⋯** menu. If the title bar shows an **Activity panel** button instead, click it. If you still don't see the panel, [check which Code tab layout you have](#check-which-layout-you-have).

If the panel disappears when a mod's [backdrop](/docs/en/plugins/mods/interface#put-a-backdrop-behind-the-conversation) shows, click **Show session rail** or **Activity panel** to bring it back.

### Minimize a pane

To keep the Terminal, Browser, [iOS Simulator](/docs/en/desktop-ios-simulator), or a [side chat](#ask-a-side-question-without-derailing-the-session) in view at a small size, click **Minimize** in the pane's header. The button requires Claude Desktop v4.0.0 or later. With a [third-party provider](/docs/en/third-party-integrations) it requires v5.11492.0 or later, so [check your version](#check-your-version). In a cloud session, the Browser pane doesn't have the button.

The minimized pane appears in the [session details panel](#see-session-details) or floats in a corner of the chat:

* **In the panel**: the minimized pane sits below the panel's cards, where you can't move or resize it. To float it over the chat instead, [hide the panel](#hide-or-show-the-session-details-panel).
* **In a corner of the chat**: hover over the minimized pane to show its header. Drag the header to move it to another corner. To resize it, drag the corner of the minimized pane nearest the center of the chat.

To get the full pane back, click **Expand** in the minimized pane's header. To close the minimized pane instead, click the close button beside **Expand**.

### Run commands in the terminal

The integrated terminal lets you run commands alongside your session without switching to another app. To open it, [select **Terminal**](#arrange-your-workspace) or press **Ctrl+\`** on macOS or Windows. The terminal opens in your session's working directory, so commands like `npm test` or `git status` see the same files that Claude is editing.
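
To confirm that the terminal and Claude are looking at the same files, you could print the directory, branch, and pending changes together. This is a minimal sketch that assumes the working directory is a Git repository and Git 2.22 or later is installed; `session_state` is a hypothetical helper name.

```shell
# session_state is a hypothetical helper. Assumes a Git repository and Git 2.22+.
session_state() {
  echo "Directory: $(pwd)"                      # the session's working directory
  echo "Branch: $(git branch --show-current)"   # the branch checked out here
  git status --short                            # modified and untracked files
}
```

Run `session_state` after Claude edits a file, and the file should appear in the status lines.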

To open a second terminal tab, click **+** above the terminal, then select **Terminal** if a menu opens.

The terminal is available in local and [SSH](#ssh-sessions) sessions, but it can be unavailable in these cases:

* **Some WSL sessions**: see [If the terminal or connectors are unavailable](/docs/en/desktop-wsl#check-for-the-terminal-and-connectors)
* **Some SSH sessions on a Windows remote machine**: ask Claude to run your commands, or use `ssh` in your own terminal

### Open and edit files

To open a file Claude mentions, click its path in the chat.

To edit a file yourself, use the [file pane](#arrange-your-workspace):

* **Local sessions**: you can edit files inside the session's working directory, except some view-only ones such as `.mcp.json` and `.claude/settings.json`. To change one, [open it in another app](#open-files-in-other-apps).
* **SSH sessions on a Linux machine, and WSL sessions**: you can edit most text files too. Requires Claude Desktop v19.28495.1 or later.
* **If the file pane is view-only**: ask Claude to edit the file. View-only cases include cloud sessions, SSH sessions on a macOS or Windows machine, and SSH or WSL sessions with a [third-party provider](/docs/en/third-party-integrations).

#### Save edits in the file pane

By default, the file pane saves your edits automatically, so it shows no **Save** button. To save edits yourself, uncheck **Auto save** in the pane's **⋯** menu. With **Auto save** off, click **Save** after you change a file to write your edits, or **Cancel** to revert them.

If the pane warns that the file changed on disk, use the warning to either save your edits over that version or discard them.

### Open files in other apps

Right-click any file path in the chat, diff viewer, or file pane to open a context menu:

* **Attach as context**: add the file to your next prompt
* **Open in**: open the file in an installed editor such as VS Code, Cursor, or Zed
* **Show in Finder** on macOS, **Show in Explorer** on Windows: open the containing folder
* **Copy**: a submenu that copies the file's **Absolute path**, **Relative path**, or **Filename**

### Switch view modes

View modes control how much detail appears in the chat transcript. To switch view modes, open the **⋯** menu after the session title, select **Transcript view**, and pick a mode. If the menu shows **View options** instead, select it and pick a mode under **Transcript view**.

To cycle through the modes, press **Ctrl+O** on macOS or Windows. The Thinking mode appears in the menu only after Claude has produced thinking in the session you're viewing.

| Mode | What it shows |
| - | - |
| **Normal** | Tool calls collapsed into summaries, with full text responses |
| **Thinking** | Tool calls collapsed into summaries, plus Claude's thinking |
| **Verbose** | Every tool call, file read, and intermediate step Claude takes, plus Claude's thinking |

Use Thinking to follow Claude's reasoning with tool calls still collapsed. Use Verbose when debugging why Claude took a particular action. Claude Desktop versions before 1.46388.1 also list a Summary mode, and a session still set to Summary opens in Normal once you update.

### Keyboard shortcuts

Press **Cmd+/** on macOS or **Ctrl+/** on Windows to see all shortcuts available in the Code tab. The table in this section shows the macOS keys. On Windows and Linux, substitute these keys:

* **Cmd+Option**: press **Alt**
* **Cmd+Ctrl**: press **Ctrl+Alt**
* **Cmd**: press **Ctrl**

Shortcuts that start with `Ctrl` stay the same on every platform.
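
The substitutions work when you apply the two-key combinations before the plain **Cmd** rule. As a rough illustration, this sketch applies them in that order; `to_windows_keys` is a hypothetical helper, and it assumes shortcuts are written with `+` between keys.

```shell
# to_windows_keys is a hypothetical helper. Assumes keys are joined with "+".
to_windows_keys() {
  # Replace the two-key combinations first so the plain Cmd rule can't split them.
  printf '%s\n' "$1" | sed \
    -e 's/Cmd+Option/Alt/' \
    -e 's/Cmd+Ctrl/Ctrl+Alt/' \
    -e 's/Cmd/Ctrl/'
}

to_windows_keys "Cmd+Option+0"   # Alt+0
to_windows_keys "Cmd+Ctrl+W"     # Ctrl+Alt+W
to_windows_keys "Cmd+Shift+D"    # Ctrl+Shift+D
to_windows_keys "Ctrl+O"         # Ctrl+O
```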

| Shortcut | Action |
| - | - |
| `Cmd` `/` | Show keyboard shortcuts |
| `Cmd` `N` | New session |
| `Cmd` `Option` `1`–`9` | On the new session screen in the [current layout](#check-which-layout-you-have), select an environment |
| `Cmd` `Option` `0` | On the new session screen in the current layout, open the [**New environment** dialog](#create-a-saved-environment) |
| `Cmd` `W` | Close session |
| `Ctrl` `Tab` / `Ctrl` `Shift` `Tab` | Switch between sessions |
| `Cmd` `Shift` `]` / `Cmd` `Shift` `[` | Next or previous session |
| `Esc` | Stop Claude's response |
| `Tab` / `Right arrow` | [Accept the suggested prompt](#accept-a-suggested-prompt) in an empty prompt box |
| `Cmd` `Shift` `D` | Toggle diff pane |
| `Cmd` `Shift` `B` | Toggle Browser pane |
| `Cmd` `Shift` `S` | Select an element in the Browser |
| `Ctrl` `` ` `` | Toggle terminal pane |
| `Cmd` `\` | Close focused pane |
| `Cmd` `Ctrl` `W` | Take focused session out of [split view](#work-in-parallel-with-sessions) |
| `Cmd` `;` | Open side chat |
| `Ctrl` `O` | Cycle view modes |
| `Cmd` `Shift` `M` | Open permission mode menu |
| `Cmd` `Shift` `I` | Open model menu |
| `Cmd` `Shift` `E` | Open effort menu |
| `1`–`9` | Select item in an open menu |

These shortcuts apply to the Code tab. In Desktop, `Shift+Tab` doesn't cycle permission modes as it does in the terminal's [interactive mode](/docs/en/interactive-mode#keyboard-shortcuts).

### Check usage

You can see how full this session's context window is in either Code tab layout:

* **Current layout**: click the context meter under the prompt box to see what is using the window by category. If the [session details panel](#see-session-details) has a **Context** card, open the card instead.
* **[Earlier layout](#check-which-layout-you-have)**: click the usage ring next to the model picker. Its popover shows your context window usage.

In either layout, type `/context` in the prompt box to print a per-category breakdown of this session's context window in the chat.

Click the usage ring to see your plan usage, which is shared across all your Claude Code surfaces. The ring is under the prompt box or next to your name at the bottom of the sidebar.

## Let Claude use your computer

Computer use lets Claude open your apps, control your screen, and work directly on your machine the way you would. Ask Claude to interact with a desktop tool that has no CLI, or automate something that only works through a GUI. For running and testing iOS apps, Desktop opens the dedicated [iOS Simulator pane](/docs/en/desktop-ios-simulator) instead of controlling your screen; the pane works without enabling computer use.

> [!NOTE]
>
> Computer use in the Code tab is available on macOS and Windows for Pro, Max, and Ultra plans, and is in public beta for Team and Enterprise plans. The Claude Desktop app must be running. On macOS, computer use requires macOS 14 or later.
>
> On Team and Enterprise, you need Claude Desktop [v18.33141.0 or later](#check-your-version), and an [Owner](/docs/en/server-managed-settings#access-control) must turn on computer use in [**Organization settings > Capabilities**](https://claude.ai/admin-settings/capabilities). [Some organizations can't turn on computer use](https://support.claude.com/en/articles/18483812-set-up-computer-use-for-team-and-enterprise-plans#h_4a9b58b109).

Check that computer use is [on in Settings](#enable-computer-use) before you ask Claude to control your screen. On macOS, you also need to grant Accessibility and Screen Recording permissions.

On macOS 15 or later, and on Windows with a Pro, Max, or Ultra plan, computer use can also run in the background in approved apps while you keep working.
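
On a Mac, you can compare your OS version against the two thresholds, macOS 14 for computer use and macOS 15 for background mode. This is a minimal sketch that checks only the OS version, not your plan or permissions; `computer_use_support` is a hypothetical helper name.

```shell
# computer_use_support is a hypothetical helper. It checks the macOS version only.
computer_use_support() {
  major=${1%%.*}   # keep the part before the first dot, such as 15 from 15.1
  if [ "$major" -ge 15 ]; then
    echo "foreground and background"
  elif [ "$major" -ge 14 ]; then
    echo "foreground only"
  else
    echo "unsupported"
  fi
}

# sw_vers exists only on macOS, so skip the call elsewhere.
if command -v sw_vers >/dev/null 2>&1; then
  computer_use_support "$(sw_vers -productVersion)"
fi
```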

> [!WARNING]
>
> Unlike the [sandboxed Bash tool](/docs/en/sandboxing), computer use runs on your actual desktop with access to whatever you approve. Claude checks each action and flags potential prompt injection from on-screen content, but the trust boundary is different. See the [computer use safety guide](https://support.claude.com/en/articles/14128542) for best practices.

### When computer use applies

Claude has several ways to interact with an app or service, and computer use is the broadest and slowest. Claude tries the most precise tool first:

* If you have a [connector](#connect-external-tools) for a service, Claude uses the connector.
* If the task is a shell command, Claude uses Bash.
* If the task is browser work and the [Browser pane](#browse-external-sites) or [Claude in Chrome](/docs/en/chrome) is available, Claude uses one of those browsers.
* If the task is running or testing an iOS app, Claude uses the [iOS Simulator pane](/docs/en/desktop-ios-simulator), which doesn't use screen control.
* If none of those apply, Claude uses computer use.

The [per-app access tiers](#app-permissions) reinforce this: browsers are capped at view-only, and terminals and IDEs at click-only, steering Claude toward the dedicated tool even when computer use is active. Screen control is reserved for things nothing else can reach, like native apps, hardware control panels, or proprietary tools without an API.
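
The order in that list can be read as a first-match chain, with computer use as the fallback. This sketch only models the ordering and isn't how Claude actually decides; `pick_tool`, its arguments, and the task labels are all hypothetical.

```shell
# pick_tool is a hypothetical model of the order above, not Claude's real logic.
# Arguments (all assumed): task kind, has a connector (yes/no), has a browser (yes/no).
pick_tool() {
  task=$1 has_connector=$2 has_browser=$3
  if [ "$has_connector" = yes ]; then
    echo "connector"
  elif [ "$task" = shell ]; then
    echo "Bash"
  elif [ "$task" = browser ] && [ "$has_browser" = yes ]; then
    echo "browser"
  elif [ "$task" = ios ]; then
    echo "iOS Simulator pane"
  else
    echo "computer use"   # nothing more precise matched
  fi
}

pick_tool browser yes yes    # connector
pick_tool shell no no        # Bash
pick_tool native-app no yes  # computer use
```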

### Enable computer use

**1. Update the desktop app**

On macOS and Windows, download or update Claude Desktop at [claude.com/download](https://claude.com/download). Then restart the app.

On Team or Enterprise, if [your version](#check-your-version) is still below v18.33141.0, check for updates again later. If a [device policy](#device-management-policies) turns off auto-updates, ask your administrator for v18.33141.0 or later.

**2. Turn on computer use**

In the desktop app, open **Settings > Capabilities**. Under **Computer use**, turn on the **Enable computer use** toggle if it's off:

* **Windows**: setup is complete
* **macOS**: continue to the next step

**3. Grant macOS permissions**

On macOS, the toggle takes effect only after you grant two system permissions:

* **Accessibility**: lets Claude click, type, and scroll
* **Screen Recording**: lets Claude see what's on your screen

Click the **Open System Settings** button next to each permission you haven't granted, then allow it.

To allow Accessibility on macOS 27.3 or later, add Claude in System Settings:

1. Open **System Settings > Privacy & Security > System & App Protection Override**.
2. If Claude is already listed, remove it so you can choose its access when you add it.
3. Click **+** and add Claude.
4. Click **Override System Protections**, which lets the Claude app control your whole Mac. If you click **Choose Apps** instead, Claude can't click or type reliably.

If the **Enable computer use** toggle is missing or grayed out, check that you meet the [plan and platform requirements](#let-claude-use-your-computer), then update and restart the app. If you have a custom role on Enterprise, ask an Owner to give that role access to computer use.
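
When you compare your version with a requirement such as v18.33141.0, compare each part as a number rather than as text. This is a minimal sketch that assumes your `sort` supports `-V`; `version_at_least` is a hypothetical helper and `18.9000.0` is a made-up installed version.

```shell
# version_at_least is a hypothetical helper. Assumes sort supports -V (version sort).
# Succeeds when the installed version ($1) is equal to or newer than the required one ($2).
version_at_least() {
  lowest=$(printf '%s\n%s\n' "$1" "$2" | sort -V | head -n 1)
  [ "$lowest" = "$2" ]
}

# 18.9000.0 is a made-up version: 9000 is less than 33141, so it's too old.
if version_at_least 18.9000.0 18.33141.0; then
  echo "new enough"
else
  echo "update needed"   # this branch runs
fi
```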

### App permissions

The first time Claude needs to use an app, a prompt appears in your session. Click **Allow for this session** or **Deny**.

The prompt also shows what level of control Claude gets for that app. These tiers are fixed by app category and can't be changed:

| Tier | What Claude can do | Applies to |
| :- | :- | :- |
| View only | See the app in screenshots | Browsers, trading platforms |
| Click only | Click and scroll, but not type or use keyboard shortcuts | Terminals, IDEs |
| Full access | Click, type, drag, and use keyboard shortcuts | Most other apps |

Apps with broad reach, like terminals, Finder or File Explorer, and System Settings or Settings, show an extra warning in the prompt so you know what approving them grants.

In Settings, the **Computer use** section where you [turn computer use on](#enable-computer-use) includes these options:

* **Denied apps**: add apps here to reject them without prompting. Claude may still affect a denied app indirectly through actions in an allowed app, but it can't interact with the denied app directly.
* **Unhide apps when Claude finishes**: when computer use isn't running in the background, Claude hides your other windows while it works so it interacts only with the approved app. When Claude finishes, hidden windows are restored unless you turn this setting off.

## Manage sessions

Each session is an independent conversation with its own context. You can run multiple sessions in parallel, branch off [side chats](#ask-a-side-question-without-derailing-the-session), let Claude check on and message your other sessions, or send work to the cloud.

### Work in parallel with sessions

Click **+ New** or **New session** in the sidebar, or press **Cmd+N** on macOS or **Ctrl+N** on Windows, to work on multiple tasks in parallel. Press **Ctrl+Tab** and **Ctrl+Shift+Tab** to switch between sessions.

You can also open a second session next to the current session or in a window of its own:

* **Side by side**: hold **Option** on macOS or **Alt** on Windows and click a session in the sidebar, or right-click the session and select **Open in**, then **Split view**
* **In its own window**: hold **Cmd** on macOS or **Ctrl** on Windows and click a session, or right-click the session and select **Open in**, then **New window**

In the split view, the pane you opened or clicked last has focus, and the other pane is dimmed. To change which session a pane shows, click in that pane to give it focus, then click a session in the sidebar. To take the focused session out of the split view, press **Cmd+Ctrl+W** on macOS or **Ctrl+Alt+W** on Windows.

#### Ask Claude to open another session

From a local session, ask Claude to show another local or SSH session in split view. For example, type "Open auth-fix in split view." This requires Claude Desktop v8.23656.0 or later.

You see an approval card first, except when the other session was started from this one or when this session is in certain [permission modes](#choose-a-permission-mode):

* **Sessions started from this one**, such as [suggested tasks](#start-a-task-that-claude-suggests): usually no card appears, unless this session is in Plan.
* **Other sessions**: when this session is in Auto or Bypass permissions, Claude usually opens the session without a card. You still see a card in some cases, such as Auto with the other session in Bypass permissions.

Some work resumes when you open a session yourself, such as a turn interrupted by quitting Desktop. That work also resumes when Claude opens the session, in that session's permission mode.

To stop Claude in local sessions from opening sessions on screen, add this [deny rule](/docs/en/permissions#manage-permissions) to `~/.claude/settings.json` or your organization's [managed settings](#managed-settings):

```json theme={null}
{
  "permissions": {
    "deny": ["mcp__ccd_window__open_session_in"]
  }
}
```

If your organization sets [`allowManagedPermissionRulesOnly`](/docs/en/settings-reference#allowmanagedpermissionrulesonly), ask your administrator to add the rule to managed settings.
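
If your settings file already has other entries, merge the rule in rather than replacing the file. One possible way is this sketch, which assumes `jq` is installed; `add_deny_rule` is a hypothetical helper name.

```shell
# add_deny_rule is a hypothetical helper. Assumes jq is installed.
add_deny_rule() {
  file=$1 rule=$2
  [ -f "$file" ] || echo '{}' > "$file"   # start from an empty object if the file is missing
  tmp=$(mktemp)
  # Append the rule; unique drops duplicates and sorts the deny list.
  jq --arg rule "$rule" \
    '.permissions.deny = ((.permissions.deny // []) + [$rule] | unique)' \
    "$file" > "$tmp" && mv "$tmp" "$file"   # replace the file only if jq succeeded
}

# Usage:
# add_deny_rule ~/.claude/settings.json mcp__ccd_window__open_session_in
```

Because duplicates are dropped, running the helper twice leaves a single copy of the rule.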

#### Run a session in its own worktree

In a project that's a Git repository, turn on **Worktree** before you start a session to run it in its own [Git worktree](/docs/en/worktrees), an isolated copy of the project. By default, **Worktree** is off and Claude works in the project folder itself.

On the [current layout](#check-which-layout-you-have), look for **Worktree** in the [row under the prompt box](#start-a-session). In these cases, you set it somewhere else:

* **With the [prompt box in the middle of the window](#start-a-session-from-a-centered-prompt-box)**: open the **Runs on** menu and turn on **Worktree** at the bottom. If a saved local or SSH environment hides the menu, set **Worktree** as [that environment's default](#use-edit-or-remove-a-saved-environment).
  * **With several folders**: select **Branch** in the **Runs on** menu, select the folder to isolate, and turn on **Worktree** at the bottom of its branch list
* **With a [third-party provider](/docs/en/third-party-integrations) and the prompt box not in the middle**: if the row shows the project folder control but not **Worktree**, click the project folder control and turn on **Worktree**
* **As the default for a [saved local or SSH environment](#create-a-saved-environment)**: set **Worktree** when you create or edit the environment
* **[Earlier layout](#check-which-layout-you-have)**: select the **worktree** checkbox beside the branch name, above the prompt box

Worktrees are stored in `<project-root>/.claude/worktrees/` by default. To store them in a custom directory instead, change the setting for your session type:

* **Local sessions**: set **Worktree location** in **Settings > Code** or **Settings > Claude Code**
* **SSH sessions**: set **Worktree folder** on the [SSH connection](/docs/en/desktop-ssh#set-the-worktree-folder-on-an-existing-connection)

You can also set a **Branch prefix** in **Settings > Code** or **Settings > Claude Code**. Desktop prepends it to every worktree branch name, which is useful for keeping Claude-created branches organized.
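
To see which worktrees exist and which branch each one uses, you can filter Git's own worktree list. This minimal sketch assumes the default `.claude/worktrees/` location; `list_session_worktrees` is a hypothetical helper name.

```shell
# list_session_worktrees is a hypothetical helper.
# Assumes worktrees are in the default <project-root>/.claude/worktrees/ location.
list_session_worktrees() {
  # Each line shows the worktree path, its commit, and its branch in brackets.
  git -C "$1" worktree list | grep -F '/.claude/worktrees/'
}

# Usage, from the project root:
# list_session_worktrees .
```

If you set a custom worktree directory, change the path in the `grep` pattern to match.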

To include gitignored files like `.env` in new worktrees, create a [`.worktreeinclude` file](/docs/en/worktrees#copy-gitignored-files-into-worktrees) in your project root. See [What worktrees share with the main checkout](/docs/en/worktrees#what-worktrees-share-with-the-main-checkout) for where a worktree session reads project settings, hooks, and skills.
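
A short sketch of building that file, assuming it takes one pattern per line; check the linked page for the exact syntax. `include_in_worktrees` is a hypothetical helper, and `.env.local` is an example filename.

```shell
# include_in_worktrees is a hypothetical helper.
# Assumes .worktreeinclude lists one pattern per line.
include_in_worktrees() {
  list="$1/.worktreeinclude"   # $1 is the project root
  shift
  for pattern in "$@"; do
    # Append the pattern only if that exact line isn't already in the file.
    grep -qxF -- "$pattern" "$list" 2>/dev/null || printf '%s\n' "$pattern" >> "$list"
  done
}

# Usage, from the project root (.env.local is an example name):
# include_in_worktrees . .env .env.local
```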

> [!NOTE]
>
> Session isolation requires [Git](https://git-scm.com/downloads). Most Macs include Git by default. Run `git --version` in Terminal to check; if it prints a version number, Git is installed. If you run into Git errors, ask Claude in [Cowork](https://claude.com/product/cowork) to help troubleshoot your setup.

#### Where MCP servers start in a worktree session

If you turn on **Worktree**, stdio [MCP servers](/docs/en/mcp) from `.mcp.json`, `~/.claude.json`, and plugins start in the main checkout. Some worktree sessions, such as an SSH session opened on a subfolder of the repository, start the servers in the worktree instead. Each server's `CLAUDE_PROJECT_DIR` variable points at the folder it starts in.

To run the servers in a worktree, start the session from your terminal with [`claude --worktree`](/docs/en/worktrees#start-claude-in-a-worktree).
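
To find out where a server actually started, one option is a small wrapper that logs the folder and then launches the real server. This is a sketch; the script and the `report_start_dir` function are hypothetical, and it assumes you can read the server's standard error output.

```shell
#!/bin/sh
# Hypothetical wrapper for a stdio MCP server.
report_start_dir() {
  # Write to stderr, because stdout carries the stdio protocol messages.
  echo "CLAUDE_PROJECT_DIR=${CLAUDE_PROJECT_DIR:-unset}" >&2
  echo "cwd=$(pwd)" >&2
}

report_start_dir

# Replace this shell with the real server command, if one was passed as arguments.
if [ "$#" -gt 0 ]; then
  exec "$@"
fi
```

To try it, set the server's `command` to the wrapper and move the original command into its `args`.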

### Add or remove folders in a session

Add folders before the session starts or while it runs:

* **Before a local or SSH session starts**: add the folders under **Folders** when you [create a saved environment](#create-a-saved-environment) or edit one, then [start the session from that saved environment](#use-edit-or-remove-a-saved-environment).
* **While a local or [SSH](#ssh-sessions) session runs**: click **+** next to the prompt box and select **Add folder**. Claude works in that folder itself, with no [worktree](#run-a-session-in-its-own-worktree).

To remove an added folder from a session on Claude Desktop [v18.57950.1 or later](#check-your-version), right-click its name in the **Environment** card of the [session details panel](#see-session-details) and select **Remove folder**.

If you can't remove a folder, follow the step that matches your case:

* **Removal fails because the folder is inside another added folder**: remove the outer folder, then the inner one.
* **Any other case, such as the [project folder](#start-a-session) or a cloud session's repository**: if the session's [saved environment](#use-edit-or-remove-a-saved-environment) lists the folder under **Folders**, remove it there. Then start a new session without the folder or any folder that contains it.

Claude can still reach a folder you removed or didn't add, for example through a parent folder in the session, the [`permissions.additionalDirectories`](/docs/en/settings-reference#permissions-additionaldirectories) setting, or [Auto or Bypass permissions mode](#choose-a-permission-mode).
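
To check the parent-folder case, you could test whether a removed folder sits under a folder that's still in the session. This sketch covers only that case, not settings or permission modes; `is_inside` and the paths in the usage comment are hypothetical.

```shell
# is_inside is a hypothetical helper. Succeeds when $1 is $2 or is nested under it.
is_inside() {
  child=$(cd "$1" && pwd -P) || return 2    # pwd -P resolves symlinks
  parent=$(cd "$2" && pwd -P) || return 2
  # The trailing slash keeps "repo-old" from matching a parent named "repo".
  case "$child/" in
    "${parent%/}"/*) return 0 ;;
    *) return 1 ;;
  esac
}

# Usage (example paths):
# is_inside ~/work/repo/api ~/work/repo && echo "still reachable through the parent"
```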

### Archive a session

Before you archive a session that has a worktree, see [Keep uncommitted changes when a session is archived](#keep-uncommitted-changes-when-a-session-is-archived). To archive a session, hover over it in the sidebar, open its menu, and select **Archive**. The session moves to your [archived sessions](#organize-and-find-sessions).

To have sessions archive themselves, go to **Settings > Code** or **Settings > Claude Code** and turn on one or both of these settings:

* **Auto-archive sessions after PR merge or close**: archives a session when its pull request merges or closes
* **Archive inactive sessions**: archives a session, including an [SSH session](#ssh-sessions), after the number of days without activity that you choose

Cloud sessions don't archive themselves. Desktop usually waits to archive a session while Claude is still working in it. To keep these settings from archiving a session, open its menu in the sidebar and select **Pin**.

#### Keep uncommitted changes when a session is archived

You can lose work in a session's worktree when the session is archived, so save what you want to keep first:

* **If you need files that Git ignores, such as `.env`**: copy them to a folder outside the worktree before the session is archived. Ignored files don't count as changes, so Desktop can delete the worktree with them in it.
* **If Desktop asks about uncommitted changes**: select **Archive anyway** to discard them, or cancel and commit them.
* **If the only changes are untracked files**: commit the ones you want to keep before a pull request that Claude opened in the session merges. After the merge, Desktop can delete them without asking.
* **In any other case with uncommitted changes**: the worktree stays on disk with its changes. For a local session, Desktop removes both about 30 days after the session is archived or you last open it, whichever is later. To keep the changes, open the session from your [archived sessions](#organize-and-find-sessions) and select **Unarchive**.
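
Before archiving, you might list everything in the worktree that isn't committed, then copy out the ignored files you need. This is a minimal sketch using standard Git commands; `show_at_risk`, `save_file`, and the paths in the usage comments are hypothetical.

```shell
# show_at_risk is a hypothetical helper. $1 is the worktree path.
show_at_risk() {
  echo "Uncommitted or untracked:"
  git -C "$1" status --short
  echo "Ignored by Git:"
  # --directory prints a fully ignored folder as one entry instead of every file in it.
  git -C "$1" ls-files --others --ignored --exclude-standard --directory
}

# save_file is a hypothetical helper. Copies file $2 from worktree $1 into folder $3.
save_file() {
  mkdir -p "$3" && cp "$1/$2" "$3/"
}

# Usage (example paths):
# show_at_risk .claude/worktrees/my-task
# save_file .claude/worktrees/my-task .env ~/worktree-backup
```

Commit the entries in the first list that you want to keep, and copy the ones in the second list, since `git status` doesn't show ignored files by default.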

### Organize and find sessions

Group, sort, and find sessions from an icon in the sidebar's session list:

* **Current layout**: hover over a heading in the session list to show the **Group and sort** icon, then click it.
  * To find archived sessions, select **View all**, then open the **Archived** tab. If you don't see that tab, open the **Active** menu and select **Archived**.
* **[Earlier layout](#check-which-layout-you-have)**: the **Filter** icon shows without hovering. Click it to arrange the list with **Group by** or **Sort by**. To show archived sessions, select **Status**, then **Archived**.

To rename a session, open it and click the session title in the title bar.

### Check and free up context

To check context usage, see [Check usage](#check-usage). When context fills up, Claude automatically summarizes the conversation and continues working. You can also type `/compact` to trigger summarization earlier and free up context space. See [the context window](/docs/en/how-claude-code-works#the-context-window) for details on how compaction works.

### Get notified when a session finishes

The desktop app sends an OS notification when a Code session finishes a task and you aren't currently viewing that session. For sessions that belong to a [project](/docs/en/claude-projects#see-what-needs-you-in-overview), you get the project's notifications instead.

### Ask a side question without derailing the session

A side chat lets you ask Claude a question about your session. Claude's answers in a side chat aren't added to the main conversation automatically. Use a side chat to understand a piece of code, check an assumption, or explore an idea.

Press **Cmd+;** on macOS or **Ctrl+;** on Windows to open a side chat, or type `/btw` in the prompt box. The side chat can read everything in the main thread up to that point. When you're done, close the side chat and return to the main session.

Side chats work in local, SSH, WSL, and cloud sessions.

### Watch background tasks

The tasks pane shows the background work running inside the current session: subagents, background shell commands, and [dynamic workflows](/docs/en/workflows). Once the session has background work, [open the **Background tasks** pane](#arrange-your-workspace).

Click any entry to see its output in the subagent pane or to stop the task. To see what other sessions are doing, use the [sidebar](#work-in-parallel-with-sessions), or ask Claude to [check on them for you](#work-across-sessions).

### Work across sessions

Claude can list your other Code tab sessions, read what each has been doing, and send messages between them. Ask in plain language: "which session touched the auth refactor?", "what did the API session conclude?", or "tell the payments session the schema changed".

You can also ask Claude to rename or archive a session. For example, ask it to archive the sessions whose PRs have merged.

Through this surface, Claude sees only the sessions the desktop app runs itself: local, [SSH](#ssh-sessions), and [WSL](/docs/en/desktop-wsl) sessions in the Code tab. Claude doesn't see cloud sessions, or sessions you started from the terminal CLI or the VS Code extension, even in worktrees of the same project. Claude also never lists the session you're asking from. For example, with nine terminal worktrees and two desktop sessions open, Claude in one desktop session reports only the other desktop session.

By default, Claude sees the 20 most recently active sessions and skips archived sessions unless you ask for them. [Cross-session messaging](/docs/en/cross-session-messaging) separately lets Claude message [your other Claude Code sessions](/docs/en/cross-session-messaging#see-which-sessions-claude-can-reach), including terminal sessions.
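
These visibility rules behave roughly like a filter. The sketch below models them on made-up data and isn't how Desktop stores sessions; `visible_sessions` and the row format are the sketch's own, and it leaves out the default limit of the 20 most recently active sessions.

```shell
# visible_sessions is a hypothetical model. $1 is the session you're asking from.
# Sample input rows: name, type, status.
visible_sessions() {
  awk -v me="$1" '$1 != me && $3 == "active" && $2 ~ /^(local|ssh|wsl)$/' |
    cut -d ' ' -f 1  # keep only the session name
}

# Made-up sessions: only "payments" passes every rule.
printf '%s\n' \
  "api local active" \
  "payments ssh active" \
  "old local archived" \
  "wt1 terminal active" \
  "web cloud active" | visible_sessions api   # payments
```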

When Claude messages another session through this surface, Claude Code shows it there as a card labeled with the sending session's title and a link back, so you can always tell where a message came from. If the receiving session is mid-task, Claude Code holds the message and Claude reads it once the current work finishes. The receiving Claude can reply, and Claude Code delivers the reply back through this surface. Claude can't deliver to an archived session, and tells you when a message doesn't go through.

Claude Code applies three safety behaviors across sessions:

* You get an approval card before Claude archives a session, except in Auto mode and Bypass permissions mode, where Claude can archive a session without one. To have Claude ask first, switch to Manual.
* Claude Code checks each message from this surface against the receiving session's [inbound controls](/docs/en/cross-session-messaging#control-inbound-messages), even when the receiving session doesn't have [cross-session messaging](/docs/en/cross-session-messaging#availability) itself. If you set [`crossSessionInbound`](/docs/en/settings-reference#crosssessioninbound) to `refuse` in the receiving session, Claude Code drops messages from this surface. Claude Code reports the refusal to the Claude desktop app. Before v2.1.234, Claude Code dropped every message from this surface to a receiving session without cross-session messaging.
* Claude Code quotes each incoming message and attributes it to the session that sent it, and Claude still follows the receiving session's own permission settings when acting on one.
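
To refuse incoming messages, you could set `crossSessionInbound` in a settings file that the receiving session reads. This sketch assumes `jq` is installed and that the key sits at the top level of the file, so confirm both the placement and the file in the settings reference; `refuse_inbound` is a hypothetical helper name.

```shell
# refuse_inbound is a hypothetical helper. Assumes jq is installed.
# Assumption: crossSessionInbound is a top-level key in the settings file.
refuse_inbound() {
  file=$1
  [ -f "$file" ] || echo '{}' > "$file"   # start from an empty object if the file is missing
  tmp=$(mktemp)
  # Set the key and keep every other setting unchanged.
  jq '.crossSessionInbound = "refuse"' "$file" > "$tmp" && mv "$tmp" "$file"
}

# Usage (the file choice is an assumption):
# refuse_inbound ~/.claude/settings.json
```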

### Start a task that Claude suggests

When Claude notices something worth fixing outside what you're working on, it suggests that work in the chat. If you want the work done, you choose whether it runs in a separate session or in this one.

In local, SSH, and cloud sessions on the [current layout](#check-which-layout-you-have), start it from the suggestion:

* **Run it in a separate session**: click the **Start session** button. To change the environment, model, [worktree](#run-a-session-in-its-own-worktree), or permissions, click the **Options** button first. From a local or SSH session, the new session uses this session's environment by default and appears under this session in the [sidebar](#work-in-parallel-with-sessions).
* **Run several in parallel**: when Claude suggests more than one task together, click the **Start all** button to give each its own session.
* **Handle it in this session**: click the **Do it here** button to send the work to Claude as a message.

On the earlier layout, click the main button on the **Suggested task** card, such as **Send to cloud** or **Start with worktree**, to run the work where the label says. For other choices, including **Do it here**, click the caret beside that button.

### Run long-running tasks in the cloud

For large refactors, test suites, migrations, or other long-running tasks, select an environment under **Cloud** in the [environment selector](#start-a-session) when starting a session. Cloud sessions run on Anthropic-managed infrastructure by default and continue even if you close the app or shut down your computer. Check back anytime to see progress or steer Claude in a different direction. You can also monitor cloud sessions from [claude.ai/code](https://claude.ai/code) or the [Claude mobile app](/docs/en/mobile).

Cloud sessions also support multiple repositories. Where you choose them depends on your layout:

* **Current layout**: in the row under the prompt box, once you select a cloud environment.
* **[Earlier layout](#check-which-layout-you-have)**: above the prompt box. To add another repository, click **+** beside the selected one.

See [Use Claude Code in the cloud](/docs/en/claude-code-on-the-web) for more on how cloud sessions work, including how to [let a session use a folder on your computer](/docs/en/claude-code-on-the-web#use-a-folder-on-your-computer-from-a-cloud-session). When one body of work needs many cloud sessions, use a [project](/docs/en/claude-projects): Claude starts and tracks the sessions for you from one conversation.

> [!NOTE]
>
> A task in an [SSH session](#ssh-sessions) can also [keep going while Desktop is disconnected](/docs/en/desktop-ssh#leave-a-task-running), but with a Claude account it can stop when its sign-in expires.

### Continue in another surface

To continue a session somewhere else, open the **⋯** menu after the session title or on the session's row in the sidebar:

* Select **Continue in cloud** to start a [cloud session](/docs/en/claude-code-on-the-web) with your conversation carried over as a summary. Before you confirm, the dialog states whether your files move too and whether this session is archived once the cloud one is ready. You can't move a session that runs over [SSH](#ssh-sessions) or in [WSL](/docs/en/desktop-wsl) this way.
* Select **Open in**, then an installed editor or your file manager, to open the session's folder in that app.

### Move a chat to Claude Code

To continue a claude.ai chat in the **Code** tab, move it to a new [local session](#start-a-session) or add it to a local session's prompt with `@`. Both options are rolling out gradually.

* **Move the chat**: right-click it in the sidebar's list of chats and select **Move to Claude Code**. If the move succeeds, a new session opens and the original chat is archived. To restore it, select **Move back to Chat** in the [session menu](#continue-in-another-surface). If you move the chat back, the Code session remains.
* **Add the chat**: type `@` in a local session's prompt box and pick the chat. The original chat stays where it is.

Claude Code saves a copy of the chat on your computer, which later sessions can read. The copy can include the chat's files and tool results. Deleting the chat leaves the copy. If your organization sets a [custom data retention period](https://support.claude.com/en/articles/10440198-configure-custom-data-retention-controls-for-enterprise-plans) for chats, that period doesn't apply to the copy.

To remove the copy, delete the session. If the session is also listed on [claude.ai/code](https://claude.ai/code), delete it there too. Other copies may remain. Anthropic also keeps a copy of the session: see [Data usage](/docs/en/data-usage) for how it's used and [how to delete it](/docs/en/data-usage#data-retention).

### Control which sessions appear on your other devices

A local or [SSH](#ssh-sessions) session shows up on your other devices once [Remote Control](/docs/en/remote-control) connects it. A connected session appears in the session list at [claude.ai/code](https://claude.ai/code) and in the Claude apps on devices signed in to your claude.ai account.

A local or SSH session connects in one of two ways:

* **You turn it on for that session**: with the session's **Remote Control** switch, or by typing `/remote-control` in its prompt box.
* **It connects when it starts**: new sessions connect automatically based on the [Remote Control dropdown](#choose-what-remote-control-does), unless [`remoteControlAtStartup`](/docs/en/settings-reference#remotecontrolatstartup) is `false` in managed settings. Until you save a choice, Desktop uses `remoteControlAtStartup` from your user or managed settings.

To see whether a session is connected, check the **Remote Control** switch in the **Environment** card of its [session details panel](#see-session-details).

#### Choose what Remote Control does

To set which sessions connect and whether other devices can start one, open **Settings > Code** or **Settings > Claude Code**.

Select one of these choices in the **Use Remote Control from your phone and other devices** dropdown:

| Choice | New Desktop sessions connect | Desktop offers your folders to other devices for [new sessions](/docs/en/remote-control#start-a-new-session-from-your-phone-or-browser) |
| :- | :- | :- |
| **Off** | No | No |
| **Only continue existing sessions** | Yes | No |
| **Only start new sessions** | No | Yes |
| **Continue and start new sessions** | Yes | Yes |

If you see the **Connect new sessions to Remote Control** switch instead, turn it on or off to set whether new sessions connect.

#### Keep sessions off your other devices

Turn Remote Control off for one session, for sessions on this computer, or for computers you manage:

* **One session**: turn off its **Remote Control** switch. In a session that connected when it started, typing `/remote-control` leaves Remote Control on and shows `Remote Control is already on. This session connected automatically when it started.` Click **Turn off** on that line to disconnect.
* **New Desktop sessions on this computer**: change the [Remote Control dropdown](#choose-what-remote-control-does) to **Off** or **Only start new sessions**, or turn off the **Connect new sessions to Remote Control** switch. If Desktop asks whether to connect new sessions, select **Keep off**. After you do, sessions you start in Desktop don't connect automatically, even when the `remoteControlAtStartup` setting says to.

  If the dropdown or switch already shows **Off** or **Only start new sessions** and you've never changed either control, Desktop has no saved choice. To keep new sessions from connecting, set `remoteControlAtStartup` to `false` in `~/.claude/settings.json`, which also stops terminal sessions from connecting automatically. Where managed settings set that key to `true`, follow the **Any session on this computer** step.
* **Folders that Desktop offers to other devices**: select **Off** or **Only continue existing sessions** in the [Remote Control dropdown](#choose-what-remote-control-does).
* **Any session on this computer, including the CLI**: set [`disableRemoteControl`](/docs/en/settings-reference#disableremotecontrol) to `true` in `~/.claude/settings.json` to stop sessions from connecting. A session that was already connected when you saved the file can stay connected until you turn Remote Control off for it.
* **Desktop sessions on computers you manage**: if you set `remoteControlAtStartup` to `false` in a computer's [highest-ranked MDM policy or managed settings file](/docs/en/managed-settings#how-claude-code-combines-managed-sources), sessions there don't connect automatically, even when the key is `true` in [server-managed settings](/docs/en/server-managed-settings). Don't use a user-level `HKCU` registry value for this. People can still turn Remote Control on for a session themselves; to prevent that, use the [admin console](#admin-console-controls). Requires Claude Desktop v4.4212.0 or later.
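As a minimal sketch, assuming Desktop has no saved choice and managed settings don't set the key to `true`, a `~/.claude/settings.json` that stops new sessions from connecting automatically could look like this. If the file already has other keys, add this one alongside them:

```json theme={null}
{
  "remoteControlAtStartup": false
}
```

This setting only affects automatic connection at startup. To stop sessions from connecting at all, use `"disableRemoteControl": true` in the same file.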

To hide a session that already appears on your other devices, archive it in Desktop. Desktop archives the session's Remote Control copy too, so it leaves the default session list on those devices. To view or delete it there, see [Archive sessions](/docs/en/claude-code-on-the-web#archive-sessions).

### Sessions from Dispatch

Dispatch is retired. To send work from your phone, see [Claude Code on mobile](/docs/en/mobile). To save your Dispatch memory and chats, see the [Dispatch help article](https://support.claude.com/en/articles/13947068).

## Extend Claude Code

Connect external services, add reusable workflows, customize Claude's behavior, and configure preview servers. To manage connectors, skills, and plugins in one place, click **Customize** or **Plugins** in the sidebar. This configuration syncs through your claude.ai account. [Cowork](https://claude.com/product/cowork) in the Desktop app gets its skills, plugins, and connectors from it, not from the CLI's `~/.claude` directory.

To find out where else the skills and plugins enabled for your claude.ai account load, see [Skills synced from claude.ai](/docs/en/skills#how-synced-skills-behave) and [Plugins synced from claude.ai](/docs/en/plugins/loading#synced-plugins).

### Connect external tools

Connectors are [MCP servers](/docs/en/mcp) with a graphical setup flow.

To add connectors in a local or [SSH](#ssh-sessions) session with a Claude account, click **+** next to the prompt box, before or during the session. Open the connector directory from the entry the menu shows:

* **Add connectors**: select it
* **Connectors**: select it, then **Browse connectors**
* **Neither entry**: click **Plugins** in the sidebar, where the directory lists connectors and plugins together

> [!NOTE]
>
> These cases are covered on other pages:
>
> * **Connectors is grayed out in a WSL session**: see [If the terminal or connectors are unavailable](/docs/en/desktop-wsl#check-for-the-terminal-and-connectors)
> * **Cloud sessions**: see [How connectors reach Claude Code](/docs/en/mcp#how-connectors-reach-claude-code)

Once connected, Claude can read your calendar, send messages, create issues, and interact with your tools directly. You can ask Claude what connectors are configured in your session. To manage or disconnect connectors, click **Customize** or **Plugins** in the sidebar and open the **Connectors** tab. If you don't see a **Connectors** tab, find your connectors in the **Your plugins** section.

For integrations not in the connector directory, [add MCP servers manually](/docs/en/mcp#installing-mcp-servers). You can also [create custom connectors](https://support.claude.com/en/articles/11175166-getting-started-with-custom-connectors-using-remote-mcp).

### Use skills

[Skills](/docs/en/skills) extend what Claude can do. Claude loads them automatically when relevant, or you can invoke one directly: type `/` in the prompt box or click the **+** button and select **Slash commands** to browse what's available. This includes [built-in commands](/docs/en/commands), your [custom skills](/docs/en/skills#create-your-first-skill), project skills from your codebase, and skills from any [installed plugins](/docs/en/plugins/install). Select one and it appears highlighted in the input field. Type your task after it and send as usual.

Local sessions load your personal skills from `~/.claude/skills/`. An [SSH](#ssh-sessions) session reads `~/.claude/skills/` from the remote host's home directory, not from your machine.

Local and cloud sessions also load the skills enabled for your claude.ai account. Local sessions skip them when your organization sets [`disableSideloadFlags`](/docs/en/settings-reference#disablesideloadflags). Cloud sessions load them instead of `~/.claude/skills/`, as [Skills in Cowork and cloud sessions](/docs/en/skills#skills-in-cowork-and-cloud-sessions) describes.

### Install plugins

[Plugins](/docs/en/plugins/overview) are reusable packages that add skills, agents, hooks, MCP servers, and LSP configurations to Claude Code. You can install plugins from the desktop app without using the terminal.

In a local session or an [SSH session](#ssh-sessions), click **+** next to the prompt box. Open the plugin browser from the entry the menu shows:

* **Add plugins**: select it
* **Plugins**: select it, then **Browse plugins**. If that's missing, select **Manage plugins**.

To enable, disable, or uninstall plugins when the **+** menu shows **Plugins**, select **Plugins > Manage plugins**. In a local session, you can also click **Customize** or **Plugins** in the sidebar.

You can install plugins at user, project, or local scope. If your organization manages plugins centrally, those plugins are available in local sessions the same way they are in the CLI, except the ones the desktop app [withholds under `disableSideloadFlags`](/docs/en/settings-reference#disablesideloadflags).

> [!NOTE]
>
> Plugins you install on your computer at user or local scope aren't available in cloud sessions. To use one there, see the **Cloud session** tab under [Install a plugin](/docs/en/plugins/install#install-a-plugin). Plugins aren't available in WSL sessions.

For the full plugin reference, including how to create your own plugins, see [plugins](/docs/en/plugins/overview).

### Configure preview servers

Claude automatically detects your dev server setup and stores the configuration in `.claude/launch.json` at the root of the folder you selected when starting the session. Preview uses this folder as its working directory, so if you selected a parent folder, subfolders with their own dev servers won't be detected automatically. To work with a subfolder's server, either start a session in that folder directly or add a configuration manually.

To customize how your server starts, for example to use `yarn dev` instead of `npm run dev` or to change the port, edit `.claude/launch.json`. The file supports JSON with comments.

```json theme={null}
{
  "version": "0.0.1",
  "configurations": [
    {
      "name": "my-app",
      "runtimeExecutable": "npm",
      "runtimeArgs": ["run", "dev"],
      "port": 3000
    }
  ]
}
```

You can define multiple configurations to run different servers from the same project, such as a frontend and an API. See the [examples](#examples) below.
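If you started the session in a parent folder, a manual entry with `cwd` can point at the subfolder's server. This is a minimal sketch; the `apps/web` folder, the `web` name, and port 3001 are hypothetical values to replace with your own:

```json theme={null}
{
  "version": "0.0.1",
  "configurations": [
    {
      "name": "web", // hypothetical name
      "runtimeExecutable": "yarn",
      "runtimeArgs": ["dev"], // runs `yarn dev`
      "cwd": "apps/web", // hypothetical subfolder, relative to the project root
      "port": 3001 // hypothetical port, replacing the default of 3000
    }
  ]
}
```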

#### Auto-verify changes

When `autoVerify` is enabled, Claude automatically verifies code changes after editing files. It takes screenshots, checks for errors, and confirms changes work before completing its response.

Auto-verify is on by default. To disable it for a project, add `"autoVerify": false` to `.claude/launch.json`, or turn off **Auto-verify changes** in the Browser pane's **⋯** menu. If the option isn't there, open **More settings** in that menu.

```json theme={null}
{
  "version": "0.0.1",
  "autoVerify": false,
  "configurations": [
    {
      "name": "my-app",
      "runtimeExecutable": "npm",
      "runtimeArgs": ["run", "dev"],
      "port": 3000
    }
  ]
}
```

When auto-verify is disabled, preview tools are still available and you can ask Claude to verify at any time.

#### Configuration fields

Each entry in the `configurations` array accepts the following fields:

| Field | Type | Description |
| - | - | - |
| `name` | string | A unique identifier for this server |
| `runtimeExecutable` | string | The command to run, such as `npm`, `yarn`, or `node` |
| `runtimeArgs` | string\[] | Arguments passed to `runtimeExecutable`, such as `["run", "dev"]` |
| `port` | number | The port your server listens on. Defaults to 3000 |
| `cwd` | string | Working directory relative to your project root. Defaults to the project root. Use `${workspaceFolder}` to reference the project root explicitly |
| `env` | object | Additional environment variables as key-value pairs, such as `{ "NODE_ENV": "development" }`. Don't put secrets here since this file is committed to your repo. For secrets, see [Set environment variables for dev servers](#set-environment-variables-for-dev-servers). |
| `autoPort` | boolean | How to handle port conflicts. See [Port conflicts](#port-conflicts) |
| `program` | string | A script to run with `node`. See [when to use `program` vs `runtimeExecutable`](#when-to-use-program-vs-runtimeexecutable) |
| `args` | string\[] | Arguments passed to `program`. Only used when `program` is set |
| `url` | string | The address the preview opens instead of `http://localhost:<port>`. See [open the preview at a specific URL](#open-the-preview-at-a-specific-url) |

##### When to use `program` vs `runtimeExecutable`

Use `runtimeExecutable` with `runtimeArgs` to start a dev server through a package manager. For example, `"runtimeExecutable": "npm"` with `"runtimeArgs": ["run", "dev"]` runs `npm run dev`.

Use `program` when you have a standalone script you want to run with `node` directly. For example, `"program": "server.js"` runs `node server.js`. Pass additional flags with `args`.
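As a side-by-side sketch, the two styles might look like this in one file. The entry names, ports, and `--verbose` flag are illustrative assumptions:

```json theme={null}
{
  "version": "0.0.1",
  "configurations": [
    {
      // Package manager style: runs `npm run dev`
      "name": "via-npm", // hypothetical name
      "runtimeExecutable": "npm",
      "runtimeArgs": ["run", "dev"],
      "port": 3000
    },
    {
      // Standalone script style: runs `node server.js --verbose`
      "name": "via-node", // hypothetical name
      "program": "server.js",
      "args": ["--verbose"], // assumes the script accepts this flag
      "port": 4000
    }
  ]
}
```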

##### Open the preview at a specific URL

By default, the preview opens `http://localhost:<port>`. Set `url` when your server needs a different address. Common cases are servers that require local HTTPS, apps that use `*.localhost` subdomains, and apps that sign you in through a redirect.

```json theme={null}
{
  "version": "0.0.1",
  "configurations": [
    {
      "name": "my-app",
      "runtimeExecutable": "npm",
      "runtimeArgs": ["run", "dev"],
      "port": 8443,
      "url": "https://localhost:8443"
    }
  ]
}
```

Localhost addresses open directly, exactly like the default port address. These include `localhost`, any `*.localhost` subdomain, `127.0.0.1`, and `::1`. For security, a localhost `url` must be your server's origin alone, with no path or query, and its port must match the entry's `port`. To show a specific page, ask Claude to navigate there after the preview opens. A localhost `url` with a path, query, or mismatched port is reported as a configuration error that names the `url` and shows the fix.
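The following sketch applies those rules to a `*.localhost` subdomain. The `/dashboard` path, the `debug` query, and port 4000 in the comments are hypothetical values that only illustrate what would be rejected:

```json theme={null}
{
  "version": "0.0.1",
  "configurations": [
    {
      "name": "my-app",
      "runtimeExecutable": "npm",
      "runtimeArgs": ["run", "dev"],
      "port": 3000,
      // Valid: origin only, and the port matches "port" above
      "url": "http://app.localhost:3000"
      // Hypothetical values that break the rules:
      //   "http://app.localhost:3000/dashboard"  (has a path)
      //   "http://app.localhost:3000?debug=1"    (has a query)
      //   "http://app.localhost:4000"            (port doesn't match)
    }
  ]
}
```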

Any other address goes through the same [site approval](#browse-external-sites) as a new site Claude opens in the preview. External addresses may include paths. Organization policies that restrict external sites in the preview still apply.

To preview a server you already run yourself, set `url` without a command. Claude attaches the preview to your running server instead of starting one:

```json theme={null}
{
  "version": "0.0.1",
  "configurations": [
    {
      "name": "my-app",
      "url": "https://app.localhost:3000"
    }
  ]
}
```

The `url` must be `http` or `https`, and must not contain a username or password.
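Because external addresses may include paths, an entry for a server that already runs elsewhere could look like this minimal sketch. The `staging` name and the `staging.example.com` address are hypothetical, and the address would still go through site approval:

```json theme={null}
{
  "version": "0.0.1",
  "configurations": [
    {
      "name": "staging", // hypothetical name
      // Hypothetical external address: https, includes a path, no credentials
      "url": "https://staging.example.com/app"
    }
  ]
}
```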

#### Port conflicts

The `autoPort` field controls what happens when your preferred port is already in use:

* **`true`**: Claude finds and uses a free port automatically. Suitable for most dev servers.
* **`false`**: Claude fails with an error. Use this when your server must use a specific port, such as for OAuth callbacks or CORS allowlists.
* **Not set (default)**: your server gets the next free port, as with `true`, except in the one case below. Before Claude Desktop v2.37337.0, Claude instead asks whether the server needs that exact port, then saves your answer in `launch.json`.

If your preferred port is in use and `autoPort` is unset, your server stays stopped when all of these hold:

* You start the server through an `npm`, `yarn`, `pnpm`, or `bun` script.
* Your preferred port is hardcoded in that script, or Claude can't inspect the script.
* You don't pass the port in `runtimeArgs`.

In that case, free the port, remove the hardcoded value, or change `port` to match the script. Setting `"autoPort": true` instead works only for a script that reads `PORT`.

Have your server read its port from the `PORT` environment variable, which carries the assigned port. When Claude moves your server to a different port, it also rewrites a `--port` or `-p` value in `runtimeArgs` to match.
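For a server that takes its port as a flag, one option is to pass it in `runtimeArgs` so Claude can rewrite it. This sketch assumes your `dev` script accepts `--port` and doesn't hardcode its own port:

```json theme={null}
{
  "version": "0.0.1",
  "configurations": [
    {
      "name": "my-app",
      "runtimeExecutable": "npm",
      // Runs `npm run dev -- --port 3000`; npm forwards arguments after `--` to the script.
      // Assumption: the dev script accepts a --port flag.
      "runtimeArgs": ["run", "dev", "--", "--port", "3000"],
      "port": 3000
    }
  ]
}
```

With `autoPort` unset and port 3000 taken, the server should get the next free port, with the `--port` value updated to match.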

#### Examples

These configurations show common setups for different project types:

> [tab] Next.js
>
> This configuration runs a Next.js app using Yarn on port 3000:
>
> ```json theme={null}
> {
>   "version": "0.0.1",
>   "configurations": [
>     {
>       "name": "web",
>       "runtimeExecutable": "yarn",
>       "runtimeArgs": ["dev"],
>       "port": 3000
>     }
>   ]
> }
> ```

> [tab] Multiple servers
>
> For a monorepo with a frontend and an API server, define multiple configurations. The frontend uses `autoPort: true` so it picks a free port if 3000 is taken, while the API server requires port 8080 exactly:
>
> ```json theme={null}
> {
>   "version": "0.0.1",
>   "configurations": [
>     {
>       "name": "frontend",
>       "runtimeExecutable": "npm",
>       "runtimeArgs": ["run", "dev"],
>       "cwd": "apps/web",
>       "port": 3000,
>       "autoPort": true
>     },
>     {
>       "name": "api",
>       "runtimeExecutable": "npm",
>       "runtimeArgs": ["run", "start"],
>       "cwd": "server",
>       "port": 8080,
>       "env": { "NODE_ENV": "development" },
>       "autoPort": false
>     }
>   ]
> }
> ```

> [tab] Node.js script
>
> To run a Node.js script directly instead of using a package manager command, use the `program` field:
>
> ```json theme={null}
> {
>   "version": "0.0.1",
>   "configurations": [
>     {
>       "name": "server",
>       "program": "server.js",
>       "args": ["--verbose"],
>       "port": 4000
>     }
>   ]
> }
> ```

## Environment configuration

The environment you pick when [starting a session](#start-a-session) determines where Claude executes and how you connect:

* **Local**: runs on your machine with direct access to your files
* **Cloud**: runs on Anthropic-managed infrastructure by default. Sessions continue even if you close the app.
* **SSH**: runs on a remote machine you connect to over SSH, such as your own servers, cloud VMs, or dev containers. A running task can [keep going while Desktop is disconnected](/docs/en/desktop-ssh#leave-a-task-running), but with a Claude account it can stop when its sign-in expires.
* **WSL** (Windows): runs inside a [WSL 2 distribution](/docs/en/desktop-wsl) on your machine, using its Linux toolchain and native paths

### Create a saved environment

A saved environment is an entry in the [environment selector](#start-a-session) that records where Claude runs, so you can start later sessions there. A local or SSH environment also holds the folders Claude works in. Saved local and SSH environments are part of the [current layout](#check-which-layout-you-have), so if you don't see them, check which layout you have and how to get the current one.

If the prompt box is in the middle of the window and you haven't started a session yet, start one in any folder first so the **Environments** submenu appears.

**1. Open the New environment dialog**

Open the dialog with the controls around the prompt box:

* **With the prompt box in the middle of the window**, use the controls under it:
  1. Open the folder menu, the first control.
  2. For a local or SSH environment, if you see **Open a folder**, select it and choose your project folder. Then open the folder menu again.
  3. In the **Environments** submenu, select the **New environment** option.
* **With the prompt box anywhere else**: open the environment selector and select **New environment** at the bottom of its menu

**2. Choose where Claude runs**

In the dialog's **Runs on** dropdown, select **Your computer**, **SSH**, or [**Cloud**](#cloud-sessions). If you see tabs, select **Local**, **SSH**, or **Cloud**.

For SSH, choose a [connection](#ssh-sessions) and a folder on the remote machine.

**3. Save the environment**

Select **Create environment** or **Add environment**.

#### Environments that Desktop creates for you

If the environment selector lists local or SSH environments you didn't create, Desktop created them for you. The first time you open the Code tab in the [current layout](#check-which-layout-you-have), Desktop creates up to eight environments. The environments come from the local and SSH folders you used most in the last month. You can [edit or delete them](#use-edit-or-remove-a-saved-environment).

#### Use, edit, or remove a saved environment

Saved environments are listed in the [environment selector](#start-a-session). If the prompt box is in the middle of the window, open the folder menu, the first control under the box, then the **Environments** submenu.

Find the environment's entry, then use, edit, or remove it:

* **Start a session**: select the entry.
* **Edit or delete**: hover over the entry and click the gear icon. To delete a local or SSH environment, click **Delete environment** in **Edit environment**.
* **Archive cloud environments**: see [Archive an environment](/docs/en/cloud-environments#archive-an-environment).

### Environment variables in local sessions

To set an environment variable for a local session, [add it to a saved local environment](#set-environment-variables-for-local-sessions), then start a new session from that environment.

Variables such as `PATH` and `CLAUDE_CONFIG_DIR` have their own instructions:

| Variable | What to do instead |
| :- | :- |
| `PATH`, the folders your system searches for programs such as `npm` | See [Session not finding installed tools](#session-not-finding-installed-tools). On Windows, Desktop doesn't read PowerShell profiles, so set `PATH` in your user or system environment variables, then quit and reopen Desktop. |
| A variable for an MCP server from [`claude_desktop_config.json`](#mcp-servers-from-the-claude-desktop-chat-app) | Quit Desktop, set it in that server's `env` block, then reopen Desktop |
| [`CLAUDE_CONFIG_DIR`](/docs/en/env-vars#variables) or [`CLAUDE_CODE_TMPDIR`](/docs/en/env-vars#variables) | Set it in [one of the places you'd set a variable for dev servers](#set-environment-variables-for-dev-servers), then quit and reopen Desktop |
| `API_TIMEOUT_MS`, `ANTHROPIC_BASE_URL`, or another variable Desktop sets itself | See [Environment variables Desktop sets itself](#environment-variables-desktop-sets-itself) |
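
For the MCP server case, a sketch of a server entry in `claude_desktop_config.json` with an `env` block might look like this. The server name, script path, variable name, and value are all hypothetical placeholders:

```json theme={null}
{
  "mcpServers": {
    "hypothetical-server": {
      "command": "node",
      "args": ["/path/to/hypothetical-server.js"],
      "env": {
        "HYPOTHETICAL_VAR": "value"
      }
    }
  }
}
```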

On macOS or Linux, if a variable you set with `export` is missing or wrong in a command Claude runs, see [Exported variable missing or wrong in commands Claude runs](#exported-variable-missing-or-wrong-in-commands-claude-runs).

#### Set environment variables for local sessions

To give local sessions your own environment variables, add them to a saved local environment and start your sessions from it. For a variable that [Desktop sets itself](#environment-variables-desktop-sets-itself), such as `API_TIMEOUT_MS`, Desktop's value can replace yours.

> [!NOTE]
>
> If a new session shows the environment above the prompt box instead of under it, you have the [earlier layout](#check-which-layout-you-have), which has no saved local environments. Use the [local environment editor](#use-the-local-environment-editor) instead.

**1. Open a local environment's form**

* **To create a saved local environment**: select [**New environment**](#create-a-saved-environment), then **Your computer** or **Local**
* **To change one you already have**: find it in the [environment selector](#start-a-session). If the prompt box is in the middle of the window, open the folder menu, the first control under the box, then the **Environments** submenu. Hover over the environment and click the gear icon to open [**Edit environment**](#use-edit-or-remove-a-saved-environment).

**2. Enter the variables**

Select **Environment variables** and enter one `KEY=value` per line. If you see **Done**, select it.

**3. Save the environment**

Select **Create environment** or **Save**.

Only sessions you start from that environment get the variables.

To set a variable for every local session, add it to the [`env` key](/docs/en/env-vars#set-variables-in-settings-files) in your `~/.claude/settings.json` file. Claude Code [ignores the value](/docs/en/settings-reference#how-env-values-interact-with-your-shell) if that variable is already in the environment Desktop starts the session with. See [environment variables](/docs/en/env-vars) for the full list of supported variables.
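As a minimal sketch, using `NODE_ENV` only as a sample variable, the `env` key in `~/.claude/settings.json` could look like this:

```json theme={null}
{
  "env": {
    "NODE_ENV": "development"
  }
}
```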

#### Set environment variables for dev servers

To give a dev server a secret without committing it to [`launch.json`](#configure-preview-servers), set it in one of these places, then restart Desktop:

* **macOS and Linux**: export it in your shell profile
* **Windows**: add it to your user or system environment variables
* **Any platform**: save it in the [local environment editor](#use-the-local-environment-editor), if you can open it

Dev servers don't get the variables you add to a [saved environment](#create-a-saved-environment) or to `~/.claude/settings.json`.
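One way to split the two kinds of variables is to keep non-secret values in `launch.json` and leave secrets out of it. In this sketch, `API_SECRET` is a hypothetical variable that your server is assumed to read from its environment:

```json theme={null}
{
  "version": "0.0.1",
  "configurations": [
    {
      "name": "my-app",
      "runtimeExecutable": "npm",
      "runtimeArgs": ["run", "dev"],
      "port": 3000,
      // Non-secret values are safe to commit here.
      // The hypothetical API_SECRET is deliberately absent: set it in your shell
      // profile, Windows environment variables, or the local environment editor.
      "env": { "NODE_ENV": "development" }
    }
  ]
}
```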

#### Use the local environment editor

To open the local environment editor, click the gear icon on the entry for your own computer, not the one on a saved environment:

* **Selector under the prompt box**: hover over the entry for your computer, the first under **Local**. If a gear icon appears, click it. If not, the editor isn't available, so set the variable for [local sessions](#set-environment-variables-for-local-sessions) or [dev servers](#set-environment-variables-for-dev-servers) another way.
* **Selector above the prompt box**: hover over **Local** and click the gear icon

Enter one `KEY=value` pair per line and click the **Save changes** button. Variables you save here are stored encrypted on your machine. Local sessions get them, but [a value that Desktop sets itself](#environment-variables-desktop-sets-itself) can replace yours. Restart Desktop to give your variables to dev servers.

#### Exported variable missing or wrong in commands Claude runs

If a command Claude runs on macOS or Linux doesn't get a variable you set with `export` in `~/.zshrc` or `~/.bashrc`, or gets the wrong value, try these in order:

**1. Start a new session**

Ask Claude to run the command again.

**2. Quit and reopen Desktop**

Then start a new session.

**3. Check your saved variables**

If a command gets the wrong value, check whether you also set the variable in a [saved environment](#use-edit-or-remove-a-saved-environment) or the [local environment editor](#use-the-local-environment-editor). If so, change the value there and start a new session.

**4. Use a saved environment**

Add the variable to a [saved local environment](#set-environment-variables-for-local-sessions), then start a new session from that environment. For a variable such as `PATH`, `CLAUDE_CONFIG_DIR`, or `API_TIMEOUT_MS`, follow [its own instructions](#environment-variables-in-local-sessions) instead.

Before v2.1.304, Claude Code doesn't pass exported variables to commands, so [check which version the session runs](#claude-code-version-in-the-code-tab).

#### Environment variables Desktop sets itself

Desktop sets some [variables](/docs/en/env-vars#variables) itself, including `API_TIMEOUT_MS` and `ANTHROPIC_BASE_URL`, so setting either one may change nothing in your local sessions. In a local session, Claude Code also [ignores a value you set](/docs/en/settings-reference#how-env-values-interact-with-your-shell) for either variable in a settings file.

* `API_TIMEOUT_MS`: a local session gets `900000`, which is 15 minutes. For a longer timeout, [install the Claude Code CLI](/docs/en/quickstart), [set the variable in your shell](/docs/en/env-vars#set-variables-in-your-shell), and run `claude` in your terminal.
* `ANTHROPIC_BASE_URL`: a local session gets Anthropic's API host when you're signed in with a Claude account. To use a gateway, set up Desktop's [third-party inference configuration](/docs/en/llm-gateway-connect#desktop-app) instead.
* `OTEL_RESOURCE_ATTRIBUTES` and `OTEL_SERVICE_NAME`: see [Set custom attributes in Desktop local sessions](/docs/en/monitoring-usage#set-custom-attributes-in-desktop-local-sessions)

#### Turn off extended thinking

[Extended thinking](/docs/en/model-config#extended-thinking) is enabled by default. It improves performance on complex reasoning tasks but uses additional tokens. To turn it off, set `MAX_THINKING_TOKENS` to `0` in a [saved local environment](#set-environment-variables-for-local-sessions) or the [local environment editor](#use-the-local-environment-editor). Thinking then turns off on the Anthropic API for [models that allow it](/docs/en/model-config#where-you-cant-turn-thinking-off).

On Opus 5, also select effort `high` or lower before you start the session. In the [current layout](#check-which-layout-you-have), open the model picker and select a level under **Effort**. If you started the session at a higher level, start a new one at `high` or lower.

#### Fixed thinking budgets

On models with [adaptive reasoning](/docs/en/model-config#adjust-effort-level), Claude Code doesn't use a positive `MAX_THINKING_TOKENS` value as a budget, because adaptive reasoning controls thinking depth instead. On Opus 4.6 and Sonnet 4.6, set `CLAUDE_CODE_DISABLE_ADAPTIVE_THINKING` to `1` to use a fixed thinking budget. Fable models, Sonnet 5 and later, Haiku 5.5, and Opus 4.7 and later always use adaptive reasoning and have no fixed-budget mode.
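A minimal sketch of a fixed budget on Opus 4.6 or Sonnet 4.6, assuming you set both variables through the `env` key in `~/.claude/settings.json` and that neither is already in the environment Desktop starts the session with. The budget of `16000` is an arbitrary sample value, not a recommendation:

```json theme={null}
{
  "env": {
    "CLAUDE_CODE_DISABLE_ADAPTIVE_THINKING": "1",
    "MAX_THINKING_TOKENS": "16000"
  }
}
```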

### Local sessions on managed devices

If the entry for your computer is grayed out in the environment selector, with the tooltip **Disabled by your organization**, your administrator has [turned off local sessions](#managed-settings). On Windows, the [WSL](/docs/en/desktop-wsl) entry is grayed out the same way, though its availability on managed devices is [governed separately](/docs/en/admin-setup#wsl-sessions-in-claude-code-desktop).

New sessions default to the first SSH connection if one is configured. If you try to continue an existing local session, Desktop shows a message that local sessions aren't available on this device. [Saved local environments](#create-a-saved-environment) show this error when you select one: `Couldn’t switch environments: the Local environment isn’t available anymore.` Choose an [SSH](#ssh-sessions) or [cloud](#cloud-sessions) environment instead, or contact your IT team.

### Cloud sessions

Cloud sessions continue in the background even if you close the app. Usage counts toward your [subscription plan limits](/docs/en/costs) with no separate compute charges.

To add, edit, or [archive](/docs/en/cloud-environments#archive-an-environment) a cloud environment, open the [environment selector](#use-edit-or-remove-a-saved-environment):

* **Add an environment**: open the [**New environment** dialog](#create-a-saved-environment), then select **Cloud** if the dialog asks where the environment runs
* **Edit or archive one of your own environments**: hover over it and click the gear icon

See [Configure cloud environments](/docs/en/cloud-environments) for details on network access and environment variables.

### SSH sessions

SSH sessions let you run Claude Code on a remote machine while using the desktop app as your interface. This is useful for working with codebases that live on cloud VMs, dev containers, or servers with specific hardware or dependencies.

The following pages cover SSH sessions:

* [SSH sessions](/docs/en/desktop-ssh): check what the remote machine needs, connect, and leave a task running
* [Troubleshoot SSH sessions](/docs/en/desktop-ssh-troubleshooting): look up a message that you see in Desktop
* [Manage SSH sessions for your organization](/docs/en/desktop-ssh-admin): restrict hosts, give your team connections, and review what Desktop puts on a remote machine

## Enterprise configuration

Organizations on Team or Enterprise plans can manage desktop app behavior through admin console controls, managed settings files, and device management policies.

### Admin console controls

Configure these settings in the [admin settings console](https://claude.ai/admin-settings/claude-code):

* **Desktop**: control whether users in your organization can access Claude Code in the desktop app
* **Mobile simulators**: if you see this toggle, use it to [turn off the iOS Simulator pane and Claude's simulator tools](/docs/en/desktop-ios-simulator#turn-off-simulators-in-organization-settings) for your organization
* **Cloud sessions**: enable or disable [cloud sessions](/docs/en/claude-code-on-the-web) for your organization
* **Remote Control**: enable or disable [Remote Control](/docs/en/remote-control) for your organization

In Enterprise organizations that have HIPAA enabled, the **Desktop** toggle is off by default, and applying the [HIPAA configuration](/docs/en/hipaa-setup) can also turn it off. If it's off, ask an [Owner](/docs/en/server-managed-settings#access-control) to turn it on.

**Cloud sessions** and **Remote Control** are also off by default in Enterprise organizations that have HIPAA enabled. With the HIPAA configuration applied, an Owner can turn them on once the organization has the [unified HIPAA configuration](/docs/en/hipaa-setup#cloud-sessions-and-remote-control-under-the-hipaa-configuration).

> [!NOTE]
>
> The OpenTelemetry form for Cowork under **Monitoring** in the admin console's [Data and privacy settings](https://claude.ai/admin-settings/data-privacy-controls) applies to Cowork sessions only. In a Cowork session on this machine, the desktop app passes that collector to Claude Code as `OTEL_*` environment variables, so the form takes effect even though Claude Code in that session [never fetches admin-console settings](#managed-settings).
>
> To export telemetry from Code tab sessions, set `CLAUDE_CODE_ENABLE_TELEMETRY` and the `OTEL_*` variables in the `env` block of your Claude Code managed settings, as shown in [administrator configuration for monitoring](/docs/en/monitoring-usage#administrator-configuration). Local, cloud, and SSH sessions each read [managed settings from different sources](#managed-settings). For the hosts a cloud session can reach, see [network access](/docs/en/cloud-environments#network-access). For the `service.name` that Code tab sessions report, see [service information](/docs/en/monitoring-usage#service-information).
>
> To find out which remote machine an SSH session ran on, see [Attribute telemetry to Desktop SSH sessions](/docs/en/monitoring-usage#attribute-telemetry-to-desktop-ssh-sessions).
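
To show where the telemetry variables go, this minimal sketch puts them in the `env` block of a managed settings file. The choice of OTLP over gRPC for both metrics and logs is an assumption, and `collector.example.com:4317` is a placeholder for your own collector. Check the monitoring page for the full set of variables your setup needs.

```json theme={null}
{
  "env": {
    "CLAUDE_CODE_ENABLE_TELEMETRY": "1",
    "OTEL_METRICS_EXPORTER": "otlp",
    "OTEL_LOGS_EXPORTER": "otlp",
    "OTEL_EXPORTER_OTLP_PROTOCOL": "grpc",
    "OTEL_EXPORTER_OTLP_ENDPOINT": "http://collector.example.com:4317"
  }
}
```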

### Managed settings

Managed settings override project and user settings and apply to Claude Code sessions in Desktop. You can set these keys in your organization's [managed settings](/docs/en/managed-settings) file or push them remotely through the admin console, unless a key's row says otherwise.

| Key | Description |
| - | - |
| `permissions.disableBypassPermissionsMode` | set to `"disable"` to prevent users from enabling Bypass permissions mode. |
| `disableAutoMode` | set to `"disable"` to make [Auto](/docs/en/permission-modes#eliminate-prompts-with-auto-mode) mode unavailable in the mode selector. Also accepted under `permissions`. |
| `autoMode` | customize what the auto mode classifier trusts and blocks across your organization. See [Configure auto mode](/docs/en/auto-mode-config). |
| `model` | set a [starting model ID for new local sessions](#set-the-model-that-new-sessions-start-on). |
| `browserExternalPageTools` | set to `"disabled"` to prevent Claude from using tools to read or act on external pages in the [Browser pane](#browse-external-sites). Users can still go to external sites themselves, and local dev server previews in the Code tab are unaffected. In [Cowork and chat](#external-browsing-settings-also-apply-to-cowork-and-chat), Claude can't use its tools on pages in the built-in browser, including localhost pages. |
| `disableMobileSimulatorTools` | set to `true` to block Claude's tools for controlling and capturing devices in the [iOS Simulator pane](/docs/en/desktop-ios-simulator#turn-off-simulator-access). The pane stays usable for the user's own taps. The value must be the JSON boolean `true`; the string `"true"` is ignored. |
| `allowMobileSimulatorToolsOutsideSandbox` | set to the JSON boolean `true` to keep Claude's iOS Simulator tools on where you require the sandbox in managed settings. [Set it wherever you require the sandbox](/docs/en/desktop-ios-simulator#keep-simulator-tools-on-with-a-required-sandbox). Requires Claude Desktop v5.1231.0 or later. |
| `disableBrowserExternalNavigation` | set to `true` to block external sites for users and Claude in the [Browser pane](#browse-external-sites). Code tab localhost previews still load. In [Cowork and chat](#external-browsing-settings-also-apply-to-cowork-and-chat), it turns off the built-in browser. HTML files that users open in Desktop's SSH and WSL sessions [don't run scripts](#turn-off-scripts-in-ssh-and-wsl-previews-for-your-organization). For the file pane, that requires Claude Desktop v7.37095.0 or later. The value must be the JSON boolean `true`; the string `"true"` is ignored. |
| `disableRemotePreviewScripts` | set to `true` to [turn off scripts in HTML files](#turn-off-scripts-in-ssh-and-wsl-previews-for-your-organization) that users open in Desktop's SSH and WSL sessions, without turning off external browsing. Desktop doesn't read it from the remote machine or the WSL distribution. The value must be the JSON boolean `true`; the string `"true"` is ignored. Requires Claude Desktop v5.1231.0 or later for the Browser pane, and v7.37095.0 or later for the file pane. |
| `sshConfigs` | pre-configure [SSH connections](/docs/en/desktop-ssh-admin#pre-configure-ssh-connections-for-your-team) that appear in the environment selector. Users can't delete managed connections or edit anything but their own **Worktree folder**. |
| `sshHostCommands` | give users [SSH connections whose host comes from a command](/docs/en/desktop-ssh-admin#distribute-commands-to-your-team), alongside their own. Desktop reads it from the managed settings file or MDM policy on the computer, and ignores it in [server-managed settings](/docs/en/server-managed-settings). Requires Claude Desktop v3.6556.0 or later on macOS or Linux, or v4.16336.0 or later on Windows, signed in with a Claude account. On Windows, Desktop also has to [connect through the OpenSSH client](/docs/en/desktop-ssh#use-your-ssh-configuration). |
| `sshHostAllowlist` | restrict [SSH sessions](/docs/en/desktop-ssh-admin#restrict-which-ssh-hosts-users-can-connect-to) to hosts whose resolved hostname matches one of these patterns. Read from managed settings only. With server-managed settings, [set the same list in both places](#which-ssh-host-allowlists-apply). |
| `disableDesktopLocalSessions` | set to `true` to turn off [Code sessions that run on the device](#local-sessions-on-managed-devices), leaving SSH sessions to other hosts and cloud sessions available. Use the JSON boolean `true`. Read from managed settings only. Requires Claude Desktop v1.37937.0 or later. With server-managed settings, [set it in both places](#keys-that-apply-from-server-managed-settings-and-managed-settings-on-a-computer). |
| `disableSshSavedPasswords` | set to the JSON boolean `true` to stop Desktop from offering to remember SSH passwords and from using saved ones when it connects. Turning it on doesn't delete passwords that are already saved. Read from managed settings only. Requires Claude Desktop v1.49585.0 or later. With server-managed settings, [set it in both places](#keys-that-apply-from-server-managed-settings-and-managed-settings-on-a-computer). |
| `desktopMcpServersListScope` | choose where your managed `allowedMcpServers` and `deniedMcpServers` lists apply to the [MCP servers that users add to the desktop app](/docs/en/managed-mcp#local-servers-in-claude-desktop). Requires Claude Desktop v6.28899.2 or later. |
| `managedMcpServers` | push MCP servers to all users of [Claude Desktop on 3P](https://claude.com/docs/third-party/claude-desktop/overview). In each entry, set a transport of `"http"`, `"sse"`, or `"stdio"`, connection details, and optionally a `toolPolicy` map to restrict that server's tools. Deliver this key through Desktop's [device management policy](#device-management-policies) or a Claude apps gateway policy's [`desktop` block](/docs/en/claude-apps-gateway-config#claude-desktop-overlay). For gateway delivery, run Claude Code v2.1.232 or later on the gateway server. Claude Code's [same-named setting](/docs/en/managed-mcp#provide-servers-through-managed-settings) takes different fields. |

If you turn a feature off with one of these four keys in a computer's [highest-ranked MDM policy or managed settings file](/docs/en/managed-settings#how-claude-code-combines-managed-sources), the feature stays off there:

* **`browserExternalPageTools`, `disableMobileSimulatorTools`, `disableBrowserExternalNavigation`**: requires Claude Desktop v4.4212.0 or later
* **`disableRemotePreviewScripts`**: requires Claude Desktop v5.1231.0 or later for the Browser pane

The feature stays off even when your [server-managed settings](/docs/en/server-managed-settings) leave that key unset or allow the feature. Don't set these keys in a user-level `HKCU` registry value. To turn the feature back on, remove the value wherever you set it.
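
The four keys don't all take the same value type, which is easy to get wrong. This minimal sketch of a managed settings file assumes you want all four features off, so keep only the keys you need.

```json theme={null}
{
  "browserExternalPageTools": "disabled",
  "disableMobileSimulatorTools": true,
  "disableBrowserExternalNavigation": true,
  "disableRemotePreviewScripts": true
}
```

`browserExternalPageTools` takes the string `"disabled"`, while the three `disable` keys take the unquoted boolean `true`.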

In Desktop's local, SSH, WSL, and Cowork sessions, you can't use the `env` key in managed settings to choose a provider, choose the session's model, or set `CLAUDE_CODE_DISABLE_FEATURE_FLAGS`.

Which managed settings reach a Desktop session depends on where that session runs. Model restrictions such as [`availableModels`](/docs/en/model-config#restrict-model-selection) are enforced in Desktop's Claude Code sessions the same way as in the terminal CLI; see [surface coverage](/docs/en/model-config#surface-coverage).

* **Local sessions on this machine**: a managed settings file deployed to disk applies. Managed settings pushed remotely through the admin console also reach these sessions on Anthropic's API when the session authenticates with an [eligible login](/docs/en/server-managed-settings#platform-availability). In that case, Claude Code [ignores most of the file on disk](/docs/en/managed-settings#how-claude-code-combines-managed-sources) by default.
* **[Cloud sessions](#cloud-sessions)**: receive [server-managed settings](/docs/en/server-managed-settings); device-deployed files don't reach them, because they run on Anthropic-managed VMs. Sessions routed to a [self-hosted environment](/docs/en/self-hosted-environments) also read the managed settings file in the runner image. [How Claude Code combines managed sources](/docs/en/managed-settings#how-claude-code-combines-managed-sources) says when that file applies. Self-hosted sessions on [Amazon Bedrock or Google Cloud's Agent Platform](/docs/en/self-hosted-environments-configuration#what-differs-from-sessions-on-the-anthropic-api) don't receive server-managed settings.
* **[SSH sessions](#ssh-sessions)**: the session reads the managed settings file from the remote host, unless a [higher-ranked source](/docs/en/managed-settings#how-claude-code-combines-managed-sources) takes priority. Desktop itself reads `sshConfigs`, `sshHostAllowlist`, `disableSshSavedPasswords`, and `disableDesktopLocalSessions` on the local machine. If you deliver more than one managed source, see [`sshConfigs`](/docs/en/settings-reference#sshconfigs) for that key and [Keys that apply from server-managed settings and managed settings on a computer](#keys-that-apply-from-server-managed-settings-and-managed-settings-on-a-computer) for the other three.
* **[Cowork](https://claude.com/docs/cowork/overview) sessions**: in a Cowork session on this machine, Claude Code never fetches admin-console settings, even when the user signs in with a Team or Enterprise account. It reads policy deployed to the machine unless your Claude Desktop configuration sets `requireCoworkFullVmSandbox`. Remote Cowork sessions receive neither admin-console settings nor machine policy. See [where and when a policy applies](/docs/en/managed-settings#where-and-when-a-policy-applies) for which device files reach Cowork, and [MCP permission rules](/docs/en/permissions#mcp) for how `Bash` and `WebFetch` rules apply to Cowork's tools.

  If you set `browserExternalPageTools` or `disableBrowserExternalNavigation`, you also [restrict Desktop's built-in browser](#external-browsing-settings-also-apply-to-cowork-and-chat) in chat and in local, full VM sandbox, and remote Cowork sessions. Desktop reads these two keys itself, separately from Claude Code, from the admin console or the machine's Claude Code MDM policy or managed settings file.

To block a claude.ai connector's tools in local and SSH sessions, use your organization's [connector tool controls](/docs/en/mcp#organization-controls-on-connector-tools). [How connectors reach Claude Code](/docs/en/mcp#how-connectors-reach-claude-code) shows which settings govern connectors in each kind of session.

To keep users from overriding `permissions.disableBypassPermissionsMode` or `disableAutoMode`, set the key in managed settings. If you set either key in the managed settings in force on the local machine, an SSH session's mode selector doesn't offer that mode, whatever the remote host sets.
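
The dotted name `permissions.disableBypassPermissionsMode` stands for a key nested under `permissions`. This minimal sketch of a managed settings file assumes you want to turn off both modes:

```json theme={null}
{
  "permissions": {
    "disableBypassPermissionsMode": "disable"
  },
  "disableAutoMode": "disable"
}
```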

For the permission, plugin, and delivery keys only a managed source can set, see [Keys only managed settings can set](/docs/en/managed-settings#managed-only-settings).

#### Keys that apply from server-managed settings and managed settings on a computer

Claude Desktop v3.1623.0 or later reads the keys below from both [server-managed settings](/docs/en/server-managed-settings) and Claude Code's [MDM policy or managed settings file](/docs/en/managed-settings#where-each-mechanism-stores-the-policy) on the computer. If you use an MDM policy, set the keys in Claude Code's policy (the `com.anthropic.claudecode` domain on macOS or `HKLM\SOFTWARE\Policies\ClaudeCode` on Windows), not in Desktop's own [device management policy](#device-management-policies).

For users on a [third-party provider](/docs/en/third-party-integrations), who don't sign in with a Claude account, see [SSH remote sessions in Claude Desktop on 3P](https://claude.com/docs/third-party/claude-desktop/ssh-remote-sessions).

| Key | What applies | To loosen it |
| - | - | - |
| `sshHostAllowlist` | a host must match each list that you set, with the exceptions under [Which SSH host allowlists apply](#which-ssh-host-allowlists-apply) | add the host to each list that you set |
| `disableDesktopLocalSessions` | `true` on the computer, or in server-managed settings once Desktop has fetched them, turns off local sessions, even when the other says `false` | remove `true` wherever you set it |
| `disableSshSavedPasswords` | `true` on the computer, or in server-managed settings once Desktop has fetched them, turns off saved passwords, even when the other says `false` | remove `true` wherever you set it |

* **An MDM policy for Claude Code and a managed settings file on one computer**: set these keys in the MDM policy. If that policy sets any policy key, Desktop [by default](/docs/en/settings-reference#managedsourcesbehavior) [ignores these keys in the file](/docs/en/managed-settings#how-claude-code-combines-managed-sources).
* **Versions before v3.1623.0**: set each key in server-managed settings too. [By default](/docs/en/settings-reference#managedsourcesbehavior), once Desktop has fetched server-managed settings, it applies these keys from that source alone.
* **The two `disable` keys**: set `true` in server-managed settings and on each computer, so that the key still applies while Desktop has only one source.
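
As a minimal sketch, assuming you want to turn off both local sessions and saved SSH passwords, you might deploy this same fragment to server-managed settings and to each computer's managed settings file:

```json theme={null}
{
  "disableDesktopLocalSessions": true,
  "disableSshSavedPasswords": true
}
```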

##### Which SSH host allowlists apply

Set the same list in server-managed settings and on each computer, because users aren't held to both lists in cases such as these:

* **After each launch, until Desktop has fetched server-managed settings**: keep a list on the computer, because without one Desktop can allow any host. Claude Desktop v4.16336.0 or later also checks hosts against a copy of the server-managed list from an earlier fetch, if it has one under 30 days old. Don't rely on that copy, because users can delete or edit it.
* **A user signs in to another organization or a personal account**: keep a list on the computer, because Desktop doesn't get your server-managed list then.
* **You set [`managedSourcesBehavior`](/docs/en/settings-reference#managedsourcesbehavior) to `"merge"` in your [highest-ranked source](/docs/en/managed-settings#compose-every-managed-source)**: give every source the same list. Desktop [combines the server-managed list with the computer's](/docs/en/settings-reference#sshhostallowlist) and can allow a host that only one of them has.

An empty array counts as a list that no host matches, unlike an unset key, which restricts nothing. To turn SSH sessions off, set an empty array in every source.
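
This minimal sketch shows a list you might copy into every source. The hostnames are placeholders, and the `*.` wildcard form allows `devboxes.example.com` and its subdomains.

```json theme={null}
{
  "sshHostAllowlist": ["bastion.example.com", "*.devboxes.example.com"]
}
```

The variant that turns SSH sessions off keeps the key and empties the array:

```json theme={null}
{
  "sshHostAllowlist": []
}
```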

#### Set the model that new sessions start on

**Set by admin** next to a model in the model picker means that your managed settings set it as [`model`](/docs/en/model-config#control-the-model-users-run-on). When the label appears and the user can select that model, new local sessions start on it instead of the user's last pick. Users can still pick another model for a session.
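
A minimal sketch of managed settings that set only the starting model follows. The value is a placeholder, so replace it with a model ID that your users can select.

```json theme={null}
{
  "model": "your-model-id"
}
```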

To stop setting the model that new sessions start on, follow these steps:

1. Remove the `model` key from each [managed source](/docs/en/managed-settings#how-claude-code-combines-managed-sources) that sets it, and have users restart Claude Desktop.
2. Have each user pick a model before they send a session's first message, in each folder they use. Until then, new sessions can still start on the model you removed.

If your [organization default model](/docs/en/model-config#organization-default-model) overrides user selection, new local sessions start on that default when the user can select it, even though your `model` takes precedence in the terminal. To let users choose, also turn off **Always start with the default model and effort level** in [**Organization settings > Models**](https://claude.ai/admin-settings/models) and in each custom role with its own default.

With the override on, a local [scheduled task](/docs/en/desktop-scheduled-tasks) whose model is left on **Default** starts on your `model` value when it runs on schedule or from **Run now**. If that model isn't available to the user, or Claude Desktop is earlier than v5.9827.0, the task starts on the organization default, provided the user can select it. For a run that starts as the app opens, see [Create a scheduled task](/docs/en/desktop-scheduled-tasks#create-a-scheduled-task).

#### Deploy skills for all users

To give every user the same skills in local and SSH sessions, deploy them as [enterprise skills](/docs/en/skills#where-skills-live), which you install once on a machine for all of its users. Install them on the machine where the session runs:

* **Local sessions**: each user's computer
* **SSH sessions**: each remote host

Install each skill at the path for that machine's platform:

| Platform | Path |
| :- | :- |
| macOS | `/Library/Application Support/ClaudeCode/.claude/skills/<skill-name>/SKILL.md` |
| Linux | `/etc/claude-code/.claude/skills/<skill-name>/SKILL.md` |
| Windows | `C:\Program Files\ClaudeCode\.claude\skills\<skill-name>\SKILL.md` |

To confirm that your skills load, test with a skill whose [frontmatter](/docs/en/skills#frontmatter-reference) sets only `name` and `description`. Start a new session and send a message, then type `/` and the first letters of the skill's name in the prompt box. The skill appears in the list.

#### Claude Code settings that behave differently in the Code tab

Because the Code tab replaces the terminal interface, some keys have a different effect or no visible effect in a local session. The table lists some of them, not all. They still apply in the terminal, so you can leave them set.

| Key | In a local session |
| - | - |
| `askUserQuestionTimeout` | the timeout doesn't apply, so a question from Claude stays open for a user to answer |
| `awaySummaryEnabled` | the key has no effect |
| `companyAnnouncements` | with Claude Desktop v5.1231.0 or later, users see one announcement, picked at random, the first time they open the Code tab after starting the app. The announcements come from the [managed source that applies on their computer](/docs/en/managed-settings#how-claude-code-combines-managed-sources) |
| `defaultShell` | commands that users type after `!` run in a shell that the app chooses: their login shell on macOS and Linux, PowerShell on Windows |
| `fileSuggestion` | the `@` file picker builds its own file list and doesn't run the command you set |
| `modelPicker` | the model picker lists the models available to each user's account. To limit them, set [`availableModels`](/docs/en/model-config#restrict-model-selection) |
| `pluginTrustMessage` | the warning that users see when they install a plugin doesn't include the message you set |
| `prUrlTemplate` | pull request links use the pull request's own URL, not the template |
| `respectGitignore` | the `@` file picker builds its own file list and doesn't read this key |
| `respondToBashCommands` | Claude responds to the output of commands that users run with `!`, whatever the value |
| `showClearContextOnPlanAccept` | users get no clear-context option when they approve a plan |
| `skipDangerousModePermissionPrompt` | the Code tab has its own confirmation for [Bypass permissions mode](#choose-a-permission-mode), and this key doesn't skip it |
| `verbose`, `viewMode` | each user chooses the view under [**Transcript view** in the session menu](#switch-view-modes) |
| `worktree.baseRef`, `worktree.sparsePaths`, `worktree.symlinkDirectories` | not used for the worktree that the Code tab creates for a session |

#### Stop Claude from using Desktop's own tools

To stop Claude from using the tools that Claude Desktop adds to Code sessions, add [deny rules](/docs/en/permissions#mcp) for their MCP servers to the [managed settings that reach the session](/docs/en/managed-settings#how-claude-code-combines-managed-sources). For an SSH session, add the rules to the managed settings that apply on the remote machine. For a WSL session, [extend your managed settings to WSL](/docs/en/admin-setup#wsl-sessions-in-claude-code-desktop).

You can't block Desktop's own tools with [`allowedMcpServers` or `deniedMcpServers`](/docs/en/managed-mcp#how-a-server-is-evaluated).

This example denies servers by the names that Claude Desktop gives them:

```json theme={null}
{
  "permissions": {
    "deny": [
      "mcp__ccd_*", "mcp__terminal", "mcp__scheduled-tasks",
      "mcp__Claude_Browser", "mcp__computer-use", "mcp__claude-in-chrome",
      "mcp__Claude_Code_iOS_Simulator", "mcp__mcp-registry", "mcp__visualize"
    ]
  }
}
```

If a machine has no managed settings yet, also set [`parentSettingsBehavior`](/docs/en/settings-reference#parentsettingsbehavior) to `"merge"`, so that Claude Code keeps applying [the policies that Desktop passes to it](/docs/en/managed-settings#let-an-embedding-host-add-policy). With these rules, Claude also loses the terminal CLI's built-in [`computer-use`](/docs/en/computer-use) and [`claude-in-chrome`](/docs/en/chrome) servers when the CLI reads the same settings.
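
For a machine that's getting its first managed settings file, the file might look like this minimal sketch. It denies only two of the servers, chosen for illustration, and `parentSettingsBehavior` sits at the top level of the file.

```json theme={null}
{
  "parentSettingsBehavior": "merge",
  "permissions": {
    "deny": ["mcp__terminal", "mcp__Claude_Browser"]
  }
}
```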

Desktop can add servers later. To find their names, look for `mcp_server_name` in [`tool_decision` events](/docs/en/monitoring-usage#tool-decision-event). Add a deny rule for each new Desktop server, replacing any space or `.` in its name with `_`.
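
To illustrate the renaming, assume an event reports a hypothetical server named `Example Server.v2`. Replacing the space and the `.` with `_`, then adding the `mcp__` prefix, would give a rule like this one:

```json theme={null}
{
  "permissions": {
    "deny": ["mcp__Example_Server_v2"]
  }
}
```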

### Device management policies

IT teams can manage the desktop app through MDM on macOS, group policy on Windows, or a policy file on Linux. Available policies include enabling or disabling the Claude Code feature. On macOS and Windows, policies can also control auto-updates.

* **macOS**: configure via the `com.anthropic.claudefordesktop` preference domain using tools like Jamf or Kandji
* **Windows**: configure via the registry at `SOFTWARE\Policies\Claude`
* **Linux**: configure via a root-owned file at `/etc/claude-desktop/managed-settings.json`, which holds the policy keys as a JSON object. Desktop refuses the file if anyone but root can write to it or to its folder. It's a different file from Claude Code's [managed settings file](/docs/en/managed-settings).

#### Restrict sign-in to your organization

To restrict which claude.ai organizations can sign in to Claude Desktop, set `forceLoginOrgUUID` in the Claude Desktop policy.

The key requires Claude Desktop v1.2581.0 or later.

On Linux, a policy file that sets only this key reads:

```json /etc/claude-desktop/managed-settings.json theme={null}
{
  "forceLoginOrgUUID": "xxxxxxxx-xxxx-xxxx-xxxx-xxxxxxxxxxxx"
}
```

Replace the placeholder with your claude.ai organization ID, shown in [claude.ai admin settings](https://claude.ai/admin-settings/organization). It's the same ID that Claude Code's [`forceLoginOrgUUID`](/docs/en/settings-reference#forceloginorguuid) setting takes. For macOS and Windows samples that set this key, see [Deploy the Claude Desktop policy](https://claude.com/docs/cowork/hipaa-setup#deploy-the-claude-desktop-policy) in the Cowork guide for HIPAA-ready organizations.

> [!WARNING]
>
> Check the `forceLoginOrgUUID` value before you deploy it. If the ID isn't your organization's, people in your organization can't use Claude Desktop unless they also belong to an organization with that ID. To recover, deploy the correct ID and have them restart Claude Desktop.

If you set the `forceLoginMethod` and `forceLoginOrgUUID` keys only in Claude Code's [managed settings](/docs/en/managed-settings), a developer who already uses a Claude API key or [Claude Console account](https://claude.com/docs/third-party/claude-desktop/claude-api#which-devices-offer-the-claude-api-account-sign-in) in Claude Desktop can keep running Code tab sessions with it.
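
For example, Claude Code managed settings like this minimal sketch don't close that gap on their own. The `"claudeai"` login method is an assumption for illustration, and the ID is a placeholder.

```json theme={null}
{
  "forceLoginMethod": "claudeai",
  "forceLoginOrgUUID": "xxxxxxxx-xxxx-xxxx-xxxx-xxxxxxxxxxxx"
}
```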

To require developers to sign in to Claude Desktop with your claude.ai organization, also deploy `forceLoginOrgUUID` in the Claude Desktop policy (in `HKLM` on Windows), with your organization ID. Unless the policy itself [selects the Claude API](https://claude.com/docs/third-party/claude-desktop/claude-api#choose-an-authentication-approach), Claude Desktop stops using a developer's API key or Console account at the app's next launch.

Check three cases before you deploy `forceLoginOrgUUID` in the Claude Desktop policy:

* **Claude Console organizations**: don't deploy `forceLoginOrgUUID` on its own with a Claude Console organization's ID, or you'd lock your people out of Claude Desktop. See [Which devices offer the Claude API account sign-in](https://claude.com/docs/third-party/claude-desktop/claude-api#which-devices-offer-the-claude-api-account-sign-in) instead.
* **Enterprise Admin Console**: if it delivers your computers' Claude Desktop configuration, update those computers to Claude Desktop v2.37337.0 or later first, because earlier versions ignore that configuration once this key is set. See [Keep a device on its managed profile](https://claude.com/docs/third-party/claude-desktop/admin-console#keep-a-device-on-its-managed-profile).
* **Third-party providers**: if people set up their own [third-party inference configuration](https://claude.com/docs/third-party/claude-desktop/in-app-configuration) in the app, Claude Desktop ignores that configuration from the next launch after you deploy this key. To keep people on Amazon Bedrock, Google Cloud's Agent Platform, Microsoft Foundry, or an LLM gateway, [deploy a configuration](https://claude.com/docs/third-party/claude-desktop/configuration) to their computers in the same Claude Desktop policy.

#### Restrict sign-in to Claude Console

If you set `forceLoginMethod` to `"console"` in Claude Code's [managed settings](/docs/en/managed-settings), people can still run local Code tab sessions with a claude.ai account. If you set `forceLoginOrgUUID` there to Console organization IDs only, those sessions don't start, but people can still use Chat with that account. To stop both, move the whole app to a third-party (3P) deployment with Claude Console sign-in.

On Claude Desktop v4.16336.0 or later, set these keys in the Claude Desktop policy:

* **`inferenceProvider`**: [set it to `anthropic`](https://claude.com/docs/third-party/claude-desktop/claude-api)
* **`deploymentMode`**: [set it to `3p`](https://claude.com/docs/third-party/claude-desktop/mdm#restrict-a-device-to-one-deployment-mode)
* **`disableDeploymentModeChooser`**: set it to `true` while any device runs an earlier version, because earlier versions ignore `deploymentMode`
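
This minimal sketch shows the three keys together as a JSON object, the form that the Linux policy file uses. It assumes some devices still run an earlier version, so it keeps `disableDeploymentModeChooser`. On macOS and Windows, set the same keys in your MDM profile or registry policy.

```json theme={null}
{
  "inferenceProvider": "anthropic",
  "deploymentMode": "3p",
  "disableDeploymentModeChooser": true
}
```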

Before you deploy, check the 3P column of the [feature comparison](https://claude.com/docs/third-party/claude-desktop/feature-matrix) and read [how your Claude Code settings apply on 3P](https://claude.com/docs/third-party/claude-desktop/code#interaction-with-claude-code%E2%80%99s-own-managed-settings). You can keep `forceLoginMethod` set to `"console"`. Deploy the policy in `HKLM` on Windows and as a [machine profile](https://claude.com/docs/third-party/claude-desktop/mdm#4-deploy-the-configuration) on macOS.

From the app's next launch, people [sign in with Claude Console](https://claude.com/docs/third-party/claude-desktop/claude-api#choose-an-authentication-approach) and can't switch the app to a claude.ai account. They can choose any Console organization, including a personal one, even with Claude Code's `forceLoginOrgUUID` set. To limit that choice, follow [Keep a device on its managed profile](https://claude.com/docs/third-party/claude-desktop/admin-console#keep-a-device-on-its-managed-profile). The Code tab [doesn't list the sessions](https://claude.com/docs/third-party/claude-desktop/data-storage#data-shared-with-standard-claude-desktop) that they started with a claude.ai account.

### Network access requirements

Desktop loads its application code and user content from Anthropic CDN hosts. Allow these hosts on your network:

```text theme={null}
anthropic.com
*.anthropic.com
claude.ai
*.claude.ai
claude.com
*.claude.com
claude.app
*.claude.app
*.claudeusercontent.com
*.claudemcpcontent.com
```

Traffic other than [voice call](#talk-to-claude-in-a-voice-call) audio is HTTPS on port 443 unless you configure a custom port for [OTLP](/docs/en/monitoring-usage), an LLM gateway, or an MCP server.

For proxy servers, custom certificate authorities, mTLS, the domains the standalone CLI needs, and the [third-party hosts that SSO needs](/docs/en/network-config#network-access-requirements), see [network configuration](/docs/en/network-config).

To reduce the number of firewall wildcards, allow these Anthropic hosts instead. Certain subdomains are dynamically generated and must remain wildcards.

```text theme={null}
anthropic.com
api.anthropic.com
s-cdn.anthropic.com
assets-proxy.anthropic.com
claude.ai
a.claude.ai
assets.claude.ai
downloads.claude.ai
*.livepreview.claude.ai
claude.com
platform.claude.com
sso.claude.com
*.livepreview.claude.app
*.claudeusercontent.com
*.claudemcpcontent.com
```

With either list, also allow these third-party hosts for browser checks:

* **`hcaptcha.com` and `*.hcaptcha.com`**: the [hCaptcha](https://www.hcaptcha.com) check at sign-in. If you block these hosts, sign-in can fail with a "couldn't verify your browser" message.
* **`challenges.cloudflare.com`**: the Cloudflare checks that claude.ai can show before a page loads, including the sign-in page. If you block this host, the check doesn't finish.
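
To check a hostname from your proxy's deny log against these lists, you could use a sketch like the one below. It covers the narrower Anthropic list plus the browser-check hosts. The `is_allowed` helper is hypothetical, and it assumes that `*.example.com` matches subdomains at any depth but not the bare domain, which your firewall may interpret differently.

```bash theme={null}
# Hypothetical helper: succeeds when the hostname is on the narrower allowlist.
# Assumption: a wildcard covers subdomains at any depth, not the bare domain.
is_allowed() {
  case "$1" in
    # Exact Anthropic hosts
    anthropic.com | api.anthropic.com | s-cdn.anthropic.com | assets-proxy.anthropic.com) return 0 ;;
    claude.ai | a.claude.ai | assets.claude.ai | downloads.claude.ai) return 0 ;;
    claude.com | platform.claude.com | sso.claude.com) return 0 ;;
    # Dynamically generated subdomains that must remain wildcards
    *.livepreview.claude.ai | *.livepreview.claude.app) return 0 ;;
    *.claudeusercontent.com | *.claudemcpcontent.com) return 0 ;;
    # Third-party hosts for browser checks
    hcaptcha.com | *.hcaptcha.com | challenges.cloudflare.com) return 0 ;;
    *) return 1 ;;
  esac
}

for host in bridge.claudeusercontent.com example.com; do
  if is_allowed "$host"; then echo "listed: $host"; else echo "not listed: $host"; fi
done
```

If a denied host is on the list, compare your firewall rule with the entry here, paying attention to how it handles wildcards.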

[Artifacts](/docs/en/artifacts) can also load fonts and JavaScript libraries from [third-party hosts](/docs/en/network-config#third-party-hosts-for-artifact-fonts-and-libraries).
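
After you update the firewall, a quick probe from a managed device can show which non-wildcard hosts still fail. This is a minimal sketch, assuming `curl` is installed and uses the same proxy as Desktop, for example through `HTTPS_PROXY`. The `check_hosts` helper is hypothetical.

```bash theme={null}
# Hypothetical helper: sends an HTTPS HEAD request on port 443 to each host.
# Any HTTP status counts as reachable; only a failed or timed-out request counts as failed.
check_hosts() {
  local failed=0 host
  for host in "$@"; do
    if curl --silent --head --output /dev/null --max-time 10 "https://$host/"; then
      echo "reachable: $host"
    else
      echo "failed: $host"
      failed=1
    fi
  done
  return "$failed"
}

# Example: check_hosts claude.ai api.anthropic.com downloads.claude.ai challenges.cloudflare.com
```

A proxy that inspects TLS can answer with its own block page, which this sketch reports as reachable, so confirm doubtful results in your proxy logs.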

If your organization has [IP allowlisting](https://support.claude.com/en/articles/13200993-restrict-access-to-claude-with-ip-allowlisting) enabled for Claude, route `bridge.claudeusercontent.com` through the same proxy egress as `claude.ai` and `api.anthropic.com`. If you can't route it that way, add the egress address your proxy uses for that host to your organization's IP allowlist, but only when that address is dedicated to your organization: a shared proxy egress range also admits the proxy vendor's other customers.

Anthropic checks connections to that host against your organization's IP allowlist using the address they arrive from. If your proxy sends traffic for it out through an address that isn't on that allowlist, Claude in Chrome and other features that connect through the bridge stop working while the rest of the app keeps working.
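
To see whether the egress address for the bridge host falls inside your allowlist, you could compare it against your ranges. This sketch assumes IPv4 addresses, allowlist entries written as CIDR ranges, and an egress address taken from your proxy's logs or vendor. The helper names are hypothetical, and the addresses come from reserved documentation ranges.

```bash theme={null}
# Hypothetical helper: converts a dotted IPv4 address to an integer.
ip_to_int() {
  echo "$1" | { IFS=. read -r a b c d; echo $(( (a << 24) + (b << 16) + (c << 8) + d )); }
}

# Hypothetical helper: succeeds when address $1 is inside CIDR range $2.
in_cidr() {
  local ip net host_bits
  ip=$(ip_to_int "$1")
  net=$(ip_to_int "${2%/*}")
  host_bits=$(( 32 - ${2#*/} ))
  # Drop the host bits and compare the network prefixes.
  [ $(( ip >> host_bits )) -eq $(( net >> host_bits )) ]
}

# Hypothetical helper: succeeds when address $1 is inside any of the remaining ranges.
on_allowlist() {
  local addr="$1" cidr
  shift
  for cidr in "$@"; do
    if in_cidr "$addr" "$cidr"; then return 0; fi
  done
  return 1
}

# Placeholder values: replace with your egress address and allowlisted ranges.
if on_allowlist 198.51.100.7 203.0.113.0/24; then echo "allowed"; else echo "not allowed"; fi
```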

### Authentication and SSO

Team and Enterprise organizations can require SSO for all users. See [authentication](/docs/en/authentication) for plan-level details and [Setting up SSO](https://support.claude.com/en/articles/13132885-setting-up-single-sign-on-sso) for SAML configuration; OIDC setup is covered in the [Claude Enterprise Administrator Guide](https://claude.com/resources/tutorials/claude-enterprise-administrator-guide).

### Data handling

In local sessions, Claude Code processes your code on your computer. Cloud sessions run on Anthropic-managed infrastructure unless your organization routes them to a [self-hosted environment](/docs/en/self-hosted-environments). Cloud sessions, including those in a self-hosted environment, send conversations and code context to Anthropic's API for processing. Local and SSH sessions send them to whichever [model provider](#feature-comparison) your deployment configures, which is Anthropic's API by default. See [data handling](/docs/en/data-usage) for details on data retention, privacy, and compliance.

### Deployment

You can distribute Desktop through enterprise deployment tools:

* **macOS**: deploy the `.pkg` installer through your mobile device management (MDM) tool, as described in [Deploy Claude Desktop for macOS](https://support.claude.com/en/articles/12611117-deploy-claude-desktop-for-macos)
* **Windows**: deploy the MSIX package. See [Deploy Claude Desktop for Windows](https://support.claude.com/en/articles/12622703-deploy-claude-desktop-for-windows) for enterprise deployment options, including silent installation

For the domains to allowlist in your firewall, see [network access requirements](#network-access-requirements) above. For proxy settings, custom certificate authorities, and LLM gateways, see [network configuration](/docs/en/network-config).

For the full enterprise configuration reference, see the [enterprise configuration guide](https://support.claude.com/en/articles/12622667-enterprise-configuration).

#### Run the Code tab on Windows virtual desktops (VDI)

[Local, cloud, and SSH sessions](#environment-configuration) in the Code tab don't need nested virtualization on a Windows virtual desktop. [Cowork](https://claude.com/docs/cowork/overview) and [WSL sessions](/docs/en/desktop-wsl) need nested virtualization for the virtual machine that each uses inside the virtual desktop. You can install and start Desktop without nested virtualization.

To deploy Desktop, add it to your base image and persist its data:

* **Base image**: with administrator rights, run the [provisioning command](https://support.claude.com/en/articles/12622703-deploy-claude-desktop-for-windows) to add the MSIX package to the image
* **User data**: on non-persistent virtual desktops, persist each user's Windows profile. If you use roaming profiles, add a profile container or another tool that persists `%LOCALAPPDATA%`, because roaming profiles exclude it by default. Make sure that your tool persists all of these folders under `%LOCALAPPDATA%`: `Claude-Data`, `Claude-3p`, and `Packages\Claude_pzs8sxrjxfjjc`. If you use FSLogix, check [what it keeps](https://claude.com/docs/third-party/claude-desktop/data-storage#virtual-desktops).

Without those folders, users lose Desktop's data at each Windows sign-in. For example, they have to sign in to their Claude account again, they lose their list of local and SSH sessions, and they have to re-add their own SSH connections. Desktop also can't [rejoin a task](/docs/en/desktop-ssh#continue-a-task-when-you-come-back) still running on a remote machine.
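
One way to test your profile tool is to leave a marker file in each folder, sign out of Windows, sign back in, and look for the markers. This is a minimal sketch, assuming Git Bash on the virtual desktop. The helper names and the `persist-check.txt` marker are hypothetical.

```bash theme={null}
# The three folders under %LOCALAPPDATA% that must persist.
folders="Claude-Data Claude-3p Packages/Claude_pzs8sxrjxfjjc"

# Hypothetical helper: run before signing out. Writes a marker into each existing folder.
mark_folders() {
  local dir
  for dir in $folders; do
    if [ -d "$1/$dir" ]; then
      : > "$1/$dir/persist-check.txt"
    else
      echo "not found: $dir"
    fi
  done
}

# Hypothetical helper: run after signing back in. Fails if any marker is missing.
verify_folders() {
  local dir lost=0
  for dir in $folders; do
    if [ -f "$1/$dir/persist-check.txt" ]; then
      echo "kept: $dir"
    else
      echo "no marker: $dir"
      lost=1
    fi
  done
  return "$lost"
}

# Example in Git Bash:
#   mark_folders "$(cygpath -u "$LOCALAPPDATA")"
#   verify_folders "$(cygpath -u "$LOCALAPPDATA")"
```

A marker is more reliable than checking that the folder exists, because an empty folder could be recreated at sign-in. Delete the markers when you finish.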

To run Code tab sessions on remote machines instead of on your virtual desktops, [turn off local sessions and distribute SSH connections](/docs/en/desktop-ssh-admin#turn-off-local-sessions-and-distribute-ssh-connections).

> [!NOTE]
>
> For what Cowork shows without nested virtualization, see [Deploy Claude Desktop for Windows](https://support.claude.com/en/articles/12622703-deploy-claude-desktop-for-windows).

## Coming from the CLI?

If you already use the Claude Code CLI, Desktop runs the same underlying engine with a graphical interface. You can run both at once on the same machine and project.

The CLI and Desktop share configuration, and they share project memory through CLAUDE.md files. By default, your [auto memory](/docs/en/memory#storage-location) notes are also available in both when you work in the same repository or folder on your computer. On Windows, notes from a [WSL](/docs/en/desktop-wsl) session usually stay separate from notes saved outside WSL.

### Move a CLI session into Desktop

To move a CLI session into Desktop, run `/desktop` in the terminal with one of these sign-ins:

* **Claude subscription**: Claude Code saves your session, opens it in the desktop app, and exits.
* **Claude Console account or API key**: Claude Code asks what to open in the app, such as a copy of your session or a new session.

The `/desktop` command works on macOS, Windows, and [Linux](/docs/en/desktop-linux) outside WSL, with these limits:

* **ARM64 Windows**: requires Claude Code v2.1.334 or later.
* **Linux**: requires Claude Code v2.1.335 or later and a graphical desktop. The command isn't available in Docker, over SSH, or in a [background session](/docs/en/agent-view).
* **Console accounts and API keys**: requires Claude Code v2.1.347 or later, or v2.1.339 or later with [feature-flag fetching](/docs/en/env-vars#features-that-need-feature-flag-fetching) on. With these sign-ins, the command isn't available through an [LLM gateway](/docs/en/llm-gateway).
* **Other providers**: the command isn't available on a [third-party provider](/docs/en/third-party-integrations) or in a [Claude apps gateway](/docs/en/claude-apps-gateway) session.

To open Desktop on the current directory without starting a terminal session, run [`claude --desktop`](/docs/en/cli-reference#cli-flags) in your shell. The `--desktop` flag requires Claude Code v2.1.285 or later, and the requirements for the `/desktop` command also apply.
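
Several version minimums can apply at once, such as Linux with a Console account. The sketch below checks your installed CLI against each one. It assumes that `claude --version` prints the version number as its first word. The helper names and setup labels are hypothetical, and the check covers versions only, not the other limits.

```bash theme={null}
# Hypothetical helper: succeeds when version $1 is at least version $2 (major.minor.patch).
version_at_least() {
  echo "$1 $2" | awk '{
    split($1, have, "."); split($2, need, ".")
    for (i = 1; i <= 3; i++) {
      if (have[i] + 0 > need[i] + 0) exit 0
      if (have[i] + 0 < need[i] + 0) exit 1
    }
    exit 0
  }'
}

# Hypothetical labels mapped to the minimum versions on this page.
min_version() {
  case "$1" in
    desktop-flag) echo 2.1.285 ;;
    arm64-windows) echo 2.1.334 ;;
    linux) echo 2.1.335 ;;
    console-with-flag-fetching) echo 2.1.339 ;;
    console) echo 2.1.347 ;;
    *) return 1 ;;
  esac
}

# Hypothetical helper: succeeds when the installed CLI meets every listed minimum.
meets_minimums() {
  local installed setup need
  # Assumption: the version number is the first word of the output.
  installed=$(claude --version | awk '{print $1}')
  for setup in "$@"; do
    need=$(min_version "$setup") || return 1
    version_at_least "$installed" "$need" || return 1
  done
}

# Example: meets_minimums desktop-flag linux console && echo "version OK"
```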

With a Claude subscription, you can also open an existing CLI session. Add `--continue` for the most recent conversation in the current directory.

For another session, add `--resume` with the ID that `/status` shows:

```bash theme={null}
claude --desktop --resume <session-id>
```

Claude Code prints `Opening session <session-id> in Claude Desktop`, the session opens in the app, and the command exits. A session name or transcript path doesn't work in place of the ID. Claude Code doesn't move a session that is open in another terminal or still running in the background.
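
If you move sessions often, a small shell function can pick between the two forms. This is a sketch that assumes a Claude subscription sign-in, and the `open_in_desktop` name is hypothetical.

```bash theme={null}
# Hypothetical helper: opens a CLI session in Desktop.
# With an argument, resumes that session ID; without one, continues
# the most recent conversation in the current directory.
open_in_desktop() {
  if [ -n "${1:-}" ]; then
    claude --desktop --resume "$1"
  else
    claude --desktop --continue
  fi
}

# Example: open_in_desktop            (most recent conversation)
# Example: open_in_desktop <session-id>
```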

You can also pick up a CLI session from inside Desktop with `/resume`. The command is available in local sessions, not in SSH, WSL, or cloud sessions.

To continue a terminal session in Desktop:

1. Close the session in the terminal.
2. In the Desktop prompt box, type `/resume`. Desktop lists the sessions you started from the CLI on this computer. Search by title, folder, or branch, and preview where each one left off.
3. Select the session. It continues in the app with its full conversation and context.

Desktop continues the same session rather than a copy, so `claude --resume` in the terminal still finds it afterwards.

> [!TIP]
>
> Use Desktop when you want to manage parallel sessions in one window, arrange panes side by side, or review changes visually. Use the CLI when you need scripting or automation, or when you prefer a terminal workflow.

### CLI flag equivalents

This table shows the desktop app equivalent for common CLI flags and environment variables.

| CLI | Desktop equivalent |
| - | - |
| `--model sonnet` | Model picker in the row under the prompt box |
| `--resume`, `--continue` | Click a session in the sidebar, or type `/resume` in the prompt box to pick up a session you started from the CLI |
| `--permission-mode` | [Mode selector](#choose-a-permission-mode) |
| `--dangerously-skip-permissions` | Bypass permissions mode. On Pro, Max, and Ultra plans, enable "Allow bypass permissions mode" in **Settings > Code** or **Settings > Claude Code**; on Team and Enterprise plans, organization policy controls it |
| `--add-dir` | [Add folders to a session](#add-folders-to-a-session) in local and SSH sessions, or select [several repositories](#run-long-running-tasks-in-the-cloud) in a cloud session |
| `--agent` | In a new local session, type `@` and select a [user-level subagent](/docs/en/sub-agents#choose-the-subagent-scope) to run the whole session with that subagent's system prompt and tool restrictions. The session runs on the model in the model picker. |
| `--allowedTools`, `--disallowedTools` | No per-session equivalent. Permission rules in [settings files](/docs/en/settings) still apply. |
| `--verbose` | [Verbose view mode](#switch-view-modes) |
| `--print`, `--output-format` | Not available. Desktop is interactive only. |
| `ANTHROPIC_MODEL` env var | Model picker in the row under the prompt box |
| `MAX_THINKING_TOKENS` env var | See [Turn off extended thinking](#turn-off-extended-thinking) |

### Shared configuration

For SSH sessions, see [Use your plugins, MCP servers, skills, and hooks in an SSH session](/docs/en/desktop-ssh#bring-your-setup-to-the-remote-machine).

In local sessions, Desktop and CLI read the same configuration files, so your setup carries over:

* **[CLAUDE.md](/docs/en/memory)** and `CLAUDE.local.md` files in your project are used by both
* **[MCP servers](/docs/en/mcp)** configured in `~/.claude.json` or `.mcp.json` work in both
* **[Hooks](/docs/en/hooks)** and **[skills](/docs/en/skills)** defined in settings apply to both
* **[Settings](/docs/en/settings)** in `~/.claude.json` and `~/.claude/settings.json` are shared. Permission rules, allowed tools, and other settings in `settings.json` apply to Desktop sessions. Some keys [behave differently in the Code tab](#claude-code-settings-that-behave-differently-in-the-code-tab).
* **Models**: in Desktop, select the model from the model picker in the row under the prompt box. You can change the model mid-session from the same picker.
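
To see which of these files a local session would share with the CLI, you could list them for a project. This is a minimal sketch for macOS or Linux that checks only the files named in this section. The `list_shared_config` helper is hypothetical.

```bash theme={null}
# Hypothetical helper: reports which shared files exist for a project
# (defaults to the current directory).
list_shared_config() {
  local project="${1:-.}" file
  for file in \
    "$project/CLAUDE.md" \
    "$project/CLAUDE.local.md" \
    "$project/.mcp.json" \
    "$HOME/.claude.json" \
    "$HOME/.claude/settings.json"; do
    if [ -f "$file" ]; then echo "found: $file"; else echo "absent: $file"; fi
  done
}

list_shared_config .
```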

#### MCP servers from the Claude Desktop chat app

The Desktop app loads MCP servers from `claude_desktop_config.json` into local Code tab sessions, alongside servers from `~/.claude.json` and `.mcp.json`. The servers from `claude_desktop_config.json` also load in a [WSL session](/docs/en/desktop-wsl), unless the session [lacks connectors](/docs/en/desktop-wsl#check-for-the-terminal-and-connectors). In a WSL session, those servers run on Windows. In an SSH session, most of them start on the remote machine: see [Plugins, connectors, and MCP servers from Desktop](/docs/en/desktop-ssh#plugins-connectors-and-mcp-servers-from-desktop).

Desktop can run several copies of a server from `claude_desktop_config.json` at once, for example one for chat and another for Cowork and the Code tab. If your server uses a fixed port, a lock file, a data file, or background sync, make sure that several copies can run side by side.
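
One way to keep copies from colliding is a launcher that gives each one its own scratch directory and lets the operating system pick a free port. This is a sketch, assuming your server reads its data directory and port from environment variables and treats port `0` as "any free port". The `run_isolated`, `MY_SERVER_DATA_DIR`, `MY_SERVER_PORT`, and `server.js` names are hypothetical.

```bash theme={null}
# Hypothetical launcher: runs a command with a private data directory,
# then removes the directory and returns the command's exit code.
# It prints nothing itself, so stdout stays free for the server.
run_isolated() {
  local instance_dir code=0
  instance_dir=$(mktemp -d) || return 1
  # Assumption: the server reads these two variables, and port 0 means "any free port".
  MY_SERVER_DATA_DIR="$instance_dir" MY_SERVER_PORT=0 "$@" || code=$?
  rm -rf "$instance_dir"
  return "$code"
}

# Example: run_isolated node server.js
```

This suits lock files and caches. Data that must outlive a copy, or that copies share, needs locking inside the server instead. The directory also stays behind if the launcher is killed before cleanup runs.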

> [!NOTE]
>
> The standalone CLI doesn't load MCP servers from `claude_desktop_config.json`. On macOS and WSL, run `claude mcp add-from-claude-desktop` to copy those servers into `~/.claude.json`. See [Import MCP servers from Claude Desktop](/docs/en/mcp#import-mcp-servers-from-claude-desktop) for the import flow and scope options.

### Feature comparison

This table compares core capabilities between the CLI and Desktop. For a full list of CLI flags, see the [CLI reference](/docs/en/cli-reference).

| Feature | CLI | Desktop |
| - | - | - |
| Permission modes | All modes including `dontAsk` | Manual, Accept edits, Plan, and Auto. `dontAsk` when [you set it as the default](#choose-a-permission-mode). Bypass permissions can also appear on Team and Enterprise plans. To keep it off there, set `permissions.disableBypassPermissionsMode` to `"disable"` in [managed settings](#managed-settings). On Pro, Max, and Ultra plans, enable it with the Settings toggle |
| [Third-party providers](/docs/en/third-party-integrations) | Amazon Bedrock, Google Cloud's Agent Platform, Microsoft Foundry | Anthropic's API by default. For gateway routing, see [connect the desktop app to a gateway](/docs/en/llm-gateway-connect#desktop-app). To run the Code tab on Amazon Bedrock, Google Cloud's Agent Platform, Microsoft Foundry, or a self-hosted LLM gateway, see [Claude Desktop on 3P](https://claude.com/docs/third-party/claude-desktop/overview). |
| [MCP servers](/docs/en/mcp) | `claude mcp add` command or a `.mcp.json` file | Connectors UI for local and SSH sessions, or the [shared configuration files](#shared-configuration) |
| [Plugins](/docs/en/plugins/overview) | `/plugin` command | Plugin manager UI |
| @mention files | With autocomplete | With autocomplete, except for a cloud session's first message |
| File attachments | [Images, by paste or drag](/docs/en/common-workflows#work-with-images) | Images, PDFs |
| Session isolation | [`--worktree`](/docs/en/cli-reference) flag | [Run a session in its own worktree](#run-a-session-in-its-own-worktree) |
| Multiple sessions | Separate terminals | Sidebar tabs |
| Recurring tasks | Cron jobs, CI pipelines | [Scheduled tasks](/docs/en/desktop-scheduled-tasks) |
| Computer use | [Enable via `/mcp`](/docs/en/computer-use) on macOS | [App and screen control](#let-claude-use-your-computer) on macOS and Windows |
| iOS simulator | Drive the simulator via [computer use](/docs/en/computer-use#test-a-simulator-flow) | [iOS Simulator pane](/docs/en/desktop-ios-simulator) opens automatically |
| Scripting and automation | [`--print`](/docs/en/cli-reference), [Agent SDK](/docs/en/headless) | Not available |
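
In JSON, the dotted `permissions.disableBypassPermissionsMode` key from the permission modes row nests under `permissions`. This sketch writes that fragment to a temporary file for review. The staging file is an assumption for illustration; merge the key into your own managed settings rather than replacing them.

```bash theme={null}
# Assumption: a temporary staging file, not a path that Claude Code reads.
staged=$(mktemp)

# Keeps Bypass permissions mode off when deployed through managed settings.
cat > "$staged" <<'EOF'
{
  "permissions": {
    "disableBypassPermissionsMode": "disable"
  }
}
EOF

cat "$staged"
```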

### What's not available in Desktop

The following features aren't available in Desktop, except where noted:

* **Third-party providers**: Desktop connects to Anthropic's API by default. To route Desktop through a gateway, or to run the Code tab on Amazon Bedrock, Google Cloud's Agent Platform, Microsoft Foundry, or a self-hosted LLM gateway, follow the links in the [Third-party providers row](#feature-comparison).
* **Linux (beta)**: computer use isn't yet available in the Linux desktop app. See [Claude Desktop on Linux](/docs/en/desktop-linux).
* **Inline code suggestions**: Desktop doesn't offer autocomplete-style code completions. It works through conversational prompts and explicit code changes, and can [suggest your next prompt](#accept-a-suggested-prompt) after Claude replies.
* **Agent teams**: coordinated teams, where Claude as the team lead assigns tasks to teammates from a shared task list, are available in the [CLI](/docs/en/agent-teams), not in Desktop. For multi-agent work inside one session, use [dynamic workflows](/docs/en/workflows), which run in Desktop; Claude can also [message and manage your other sessions](#work-across-sessions) directly.
* **Code Mode**: Desktop sessions start without the experimental [Code Mode](/docs/en/code-mode), even if you turn it on in your settings. To use it, run the CLI in a terminal.
* **Terminal-dialog commands**: built-in commands that open an interactive panel in the terminal behave differently in the Code tab. Edit [settings files](/docs/en/settings) directly to manage permission rules and configuration, or run the commands from the standalone CLI.
  * `/config` opens **Settings > Code** or **Settings > Claude Code**.
  * Some other commands, such as `/ide`, reply with `isn't available in this environment`.

## Troubleshooting

The sections below cover issues specific to the desktop app. For runtime API errors that appear in the chat, such as `API Error: 500`, `529 Overloaded`, `429`, or `Prompt is too long`, see the [Error reference](/docs/en/errors).

For an SSH connection or session that fails, see [Troubleshoot SSH sessions](/docs/en/desktop-ssh-troubleshooting).

### Check your version

To see which version of the desktop app you're running:

* **macOS**: click **Claude** in the menu bar, then **About Claude**
* **Windows**: click **Help**, then **About Claude**

Click the version number to copy it to your clipboard.

To update, select **Claude > Check for Updates…** on macOS or **Help > Check for Updates…** on Windows. For a Microsoft Store install, update in the Store. If your organization [turns off auto-updates](#device-management-policies), **Check for Updates…** is hidden, so ask your administrator for the update.

To get new versions sooner on Claude Desktop v4.29.0 or later, set **Release channel** to **Latest**. Go to **Settings > This computer > System**, or to **Settings > Desktop app** if the menu doesn't list **This computer**. For where the setting is available and what to expect when you switch back to **Stable**, see [Choose a release channel](https://support.claude.com/en/articles/10065433-install-claude-desktop#h_ac219b3bde).

#### Claude Code version in the Code tab

To see which version of Claude Code a session runs, type `/status` in a local session in the **Code** tab and read the **Claude Code** row, which shows a version such as `2.1.286`.

To get a newer version for local sessions, [update Desktop](#check-your-version), then start a new session.

In a local session, the **Code** tab runs its own copy of Claude Code, which has its own version number. The desktop app downloads and updates that copy, so it can differ from the `claude` command in your terminal, and updating one doesn't update the other.

### Check which layout you have

If a new session shows the [environment](#start-a-session) above the prompt box instead of under it, you have the earlier layout. If you use a [third-party provider](/docs/en/third-party-integrations), move the environment under the prompt box by [updating Desktop](#check-your-version). The version you need depends on where your sessions run:

* **On your computer**: v3.1623.0 or later
* **On your organization's infrastructure**: v4.29.0 or later, from your administrator. If you don't know where your sessions run, ask your administrator.

In the earlier layout, choose the environment and any project folder or repository above the prompt box, and the permission mode and model in the row under it. The earlier layout lacks the [session details panel](#see-session-details) and [saved local and SSH environments](#create-a-saved-environment).

### 403 or authentication errors in the Code tab

For a card titled `Sign in again to continue`, see [what to do when you're asked to sign in again](/docs/en/errors#claude-code-needs-a-recent-sign-in).

If you see `Error 403: Forbidden` or other authentication failures when using the Code tab:

1. Sign out and back in from the app menu. This is the most common fix.
2. Verify you have an active paid subscription: Pro, Max, Ultra, Team, or Enterprise.
3. If the CLI works but Desktop doesn't, quit the desktop app completely instead of only closing the window, then reopen it and sign in again.
4. Check your internet connection and proxy settings.

### Blank or stuck screen on launch

If the app opens but shows a blank or unresponsive screen:

1. Restart the app.
2. Check for updates, then restart when the update is ready:
   * **macOS**: select **Claude > Check for Updates…** in the menu bar
   * **Windows**: press the **Alt** key and select **Help > Check for Updates…** in the menu, or update through the Microsoft Store if you installed the app from there
   * **Linux**: [update with apt](/docs/en/desktop-linux#update)
3. On a managed network, confirm your firewall allows the CDN hosts in [network access requirements](#network-access-requirements).
4. On Windows, check Event Viewer for crash logs under **Windows Logs > Application**.

### "Failed to load session"

If you see `Failed to load session`, the selected folder may no longer exist, a Git repository may require Git LFS that isn't installed, or file permissions may prevent access. Try selecting a different folder or restarting the app.
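
To narrow down which of these causes applies, you could check them in order from a terminal. This is a minimal sketch for macOS, Linux, or Git Bash. The `diagnose_folder` helper is hypothetical, and it assumes that LFS rules live in the `.gitattributes` file at the top of the folder.

```bash theme={null}
# Hypothetical helper: reports the first likely cause it finds for the given folder.
diagnose_folder() {
  local dir="$1"
  if [ ! -d "$dir" ]; then
    echo "folder doesn't exist"
    return 1
  fi
  if [ ! -r "$dir" ] || [ ! -x "$dir" ]; then
    echo "no permission to open the folder"
    return 1
  fi
  # Assumption: only the top-level .gitattributes declares LFS filters.
  if grep -qs 'filter=lfs' "$dir/.gitattributes" && ! git lfs version >/dev/null 2>&1; then
    echo "repository uses Git LFS, but Git LFS isn't installed"
    return 1
  fi
  echo "none of these causes found"
}

# Example: diagnose_folder ~/projects/my-app
```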

### Claude Code is "newer than the maximum version allowed by your organization"

When the desktop app's [own copy of Claude Code](#claude-code-version-in-the-code-tab) is newer than the limit your organization sets with [`requiredMaximumVersion`](/docs/en/settings-reference#requiredmaximumversion), local sessions fail with an error whose details show this message. Ask your administrator to raise the limit to at least the Claude Code version in the message, or to remove it.

### Session not finding installed tools

If Claude can't find command-line tools such as `npm` or `node`:

1. Verify that the tools work in your regular terminal.
2. Check that your shell profile adds them to PATH.
3. Restart the desktop app to reload environment variables.

### Git and Git LFS errors

Sessions that run in their own worktree need Git. If you see "Git is required," install [Git](https://git-scm.com/downloads), or [Git for Windows](https://git-scm.com/downloads/win) on Windows, and try again. On Windows, Claude Desktop versions before 1.49585.0 asked for Git before starting any local session; if you see that prompt and aren't using worktrees, update the app.

If you see "Git LFS is required by this repository but is not installed," install Git LFS from [git-lfs.com](https://git-lfs.com/), run `git lfs install`, and restart the app.

### MCP servers not working on Windows

If MCP server toggles don't respond or servers fail to connect on Windows:

1. Check that the server is properly configured in your settings.
2. Restart the app.
3. Verify that the server process is running in Task Manager.
4. Review server logs for connection errors.

### App won't quit

* **macOS**: press Cmd+Q. If the app doesn't respond, use Force Quit with Cmd+Option+Esc, select Claude, and click Force Quit.
* **Windows**: use Task Manager with Ctrl+Shift+Esc to end the Claude process.

### Windows-specific issues

* **PATH not updated after install**: open a new terminal window. PATH updates only apply to new terminal sessions.
* **Concurrent installation error**: if you see an error about another installation in progress but there isn't one, try running the installer as Administrator.

### "Branch doesn't exist yet" when opening in CLI

Cloud sessions can create branches that don't exist on your local machine. Click the branch name in the session and select **Copy branch name**, then fetch it locally:

```bash theme={null}
# Download the branch from the remote, then switch to it
git fetch origin <branch-name>
git checkout <branch-name>
```

### Still stuck?

* Open **Help > Get Support** in the desktop app, or visit the [Claude support center](https://support.claude.com/) directly
* For problems that also reproduce in the standalone `claude` CLI, search or file a bug on [GitHub Issues](https://github.com/anthropics/claude-code/issues)

When reporting a problem, include your desktop app version, your operating system, the exact error message, and relevant logs. To save the logs as a zip file, open **Help > Troubleshooting** and select the item that starts with **Show Logs**. Review log excerpts before posting them to a public issue; they can include file paths and other details from your environment.
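
A first pass with `sed` can mask the most common personal details before you review an excerpt by hand. This is a minimal sketch that replaces only your home directory path and email addresses. The `redact_log` helper and the file names are hypothetical.

```bash theme={null}
# Hypothetical helper: masks the home directory and email addresses.
# Reads the named files, or standard input when no file is given.
redact_log() {
  sed -e "s|$HOME|~|g" \
      -e 's/[A-Za-z0-9._%+-]\{1,\}@[A-Za-z0-9.-]\{1,\}\.[A-Za-z]\{2,\}/<email>/g' \
      "$@"
}

# Example (hypothetical file names): redact_log excerpt.log > excerpt-redacted.log
```

It doesn't catch hostnames, tokens, or project names, so read the output before you post it.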