# Test iOS apps in the simulator
Source: https://code.claude.com/docs/en/desktop-ios-simulator

Claude Code Desktop opens your app in the iOS Simulator pane when Claude builds, runs, or checks it.

> [!NOTE]
>
> The iOS Simulator pane is in public beta in Claude Code Desktop on macOS. It's available on Pro, Max, Ultra, Team, and Enterprise plans, except in Enterprise organizations that have a HIPAA configuration enabled. It isn't available if you use a [third-party provider](/docs/en/third-party-integrations).

The iOS Simulator pane shows your app running in Apple's iOS Simulator next to your conversation in Claude Code Desktop. When Claude builds, installs, launches, or checks your app in a simulator, the pane opens automatically and streams the device screen live. Use it to watch Claude run and test your app, or to tap through the app yourself while Claude keeps working.

In the desktop app, Claude controls the simulator directly, so you don't need [computer use](/docs/en/desktop#let-claude-use-your-computer) and can keep using your screen. From the CLI, Claude reaches the iOS Simulator through [computer use](/docs/en/computer-use#test-a-simulator-flow) instead.

## Requirements

The simulator pane uses Apple's simulator tooling, which the desktop app doesn't include. Before starting a session, make sure you have:

* Claude Desktop v1.24012.0 or later
* A Mac with macOS 15 or later
* [Xcode](https://developer.apple.com/xcode/) with the iOS platform installed, which provides the simulator devices. If Xcode lists no simulators yet, see [The simulator pane says no simulators were found](#the-simulator-pane-says-no-simulators-were-found)
  * Xcode 26.x or Xcode 27 is recommended, and the pane works with either. If you have more than one Xcode installed, see [Choose which Xcode the simulator pane uses](#choose-which-xcode-the-simulator-pane-uses)
  * To test on an iPhone Duo, you need Xcode 27.1 or later. See [Test your app on an iPhone Duo](#test-your-app-on-an-iphone-duo) for what else you need
  * To test on an Apple TV or Apple Vision Pro simulator, see [Test a tvOS or visionOS app](#test-a-tvos-or-visionos-app) for what else you need
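
You can check the macOS and Xcode requirements from Terminal. The following is a minimal sketch, assuming `xcodebuild -version` prints a first line such as `Xcode 26.4`. The function names `version_ge` and `check_requirements` are hypothetical, and the sketch doesn't check the Claude Desktop version.

```bash
# Hypothetical helper: succeeds when dotted version $1 is at least version $2.
version_ge() {
  awk -v have="$1" -v need="$2" 'BEGIN {
    split(have, h, /\./); n = split(need, r, /\./)
    for (i = 1; i <= n; i++) {
      if (h[i] + 0 > r[i] + 0) exit 0
      if (h[i] + 0 < r[i] + 0) exit 1
    }
    exit 0
  }'
}

# Hypothetical helper: reports the macOS version and the selected Xcode version.
check_requirements() {
  macos=$(sw_vers -productVersion)
  # Assumption: the version is the second word on the first line of output.
  xcode=$(xcodebuild -version | awk 'NR == 1 { print $2 }')

  if version_ge "$macos" 15; then
    echo "macOS $macos: ok"
  else
    echo "macOS $macos: needs 15 or later"
  fi

  if version_ge "$xcode" 26; then
    echo "Xcode $xcode: ok"
  else
    echo "Xcode $xcode: older than the recommended versions"
  fi
}
```

Paste the functions into Terminal, then run `check_requirements`.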

> [!NOTE]
>
> On this page, "device" refers to a simulated iPhone or iPad, not physical hardware. You manage these simulator devices in Device Hub on Xcode 27, or under **Window > Devices and Simulators** on Xcode 26 and earlier.

To use the simulator pane, Claude needs a Claude Desktop session that runs on your Mac, such as a [local session](/docs/en/desktop#environment-configuration). If you use [Projects](/docs/en/claude-projects), see [Test your iOS app from Projects](#test-your-ios-app-from-projects).

### Choose which Xcode the simulator pane uses

If you have more than one Xcode installed, such as Xcode 26.x alongside Xcode 27, the pane uses whichever one `xcode-select` points at. To use a different install, select it by its path.

For example, if the Xcode you want is installed as `/Applications/Xcode-26.4.app`, run this in Terminal:

```bash
sudo xcode-select -s /Applications/Xcode-26.4.app
```

Then quit and reopen Claude Desktop so the pane uses the newly selected Xcode.

To check which install is selected, run `xcode-select -p`. It prints the selected install's Developer folder, such as `/Applications/Xcode-26.4.app/Contents/Developer`.
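
To see every install next to the selected one, you could use a sketch like this. It assumes your Xcode apps sit in `/Applications` with names that start with `Xcode`; the `list_xcodes` name is hypothetical.

```bash
# Hypothetical helper: lists Xcode installs and marks the selected one with "*".
list_xcodes() {
  apps_dir=${1:-/Applications}   # Assumption: installs live in /Applications
  selected=$(xcode-select -p)    # The selected install's Developer folder

  for app in "$apps_dir"/Xcode*.app; do
    [ -d "$app" ] || continue    # Skip the literal pattern when nothing matches
    if [ "$selected" = "$app/Contents/Developer" ]; then
      echo "* $app"
    else
      echo "  $app"
    fi
  done
}
```

Run `list_xcodes` in bash, then pass the path you want to `sudo xcode-select -s`.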

## Run your app in the simulator

You don't need a command or setting to open the simulator pane. Claude opens it when it runs your app in a simulator.

**1. Open your iOS project**

In Claude Code Desktop, open the **Code** tab and start a session with your app's project as the [project folder](/docs/en/desktop#start-a-session). Any project that builds an app for the iOS Simulator works.

**2. Ask Claude to run or test the app**

Phrase the task around running or verifying the app. For example:

```text
Build the app and run it in the simulator to check the onboarding flow.
```

**3. Watch the app in the simulator pane**

When the app starts in a simulator, the iOS Simulator pane opens next to the conversation. The first time Claude uses a device, the desktop app might ask you to allow it; see [Grant Claude access to a device](#grant-claude-access-to-a-device). Claude installs the app, taps through it, and reads the screen to verify its own changes while you watch.

When your request is about seeing the app, for example "does the new screen look right?", Claude starts a simulator before it begins the work. After Claude fixes a bug or changes a screen, ask it to verify the change.

The simulator pane shows whichever device the app actually launched in. To test on a specific device, name it in your request, for example "run it on the iPhone SE simulator", and Claude targets that device when it builds and launches.

A device Claude boots also appears in Apple's Simulator app, or in Device Hub on Xcode 27. Claude can install the app on a device you already have booted.
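
To find the exact device name to put in a request, you can list the available simulators and their state. This sketch assumes `xcrun simctl list devices available` prints each device as `Name (UDID) (State)`; the `simulator_names` function is hypothetical.

```bash
# Hypothetical helper: prints "State: Name" for each booted or shut-down simulator.
# Assumption: device lines look like "    iPhone 17 (UDID) (Shutdown)".
simulator_names() {
  xcrun simctl list devices available |
    sed -n -E 's/^ +(.+) \([0-9A-F-]{36}\) \((Booted|Shutdown)\).*$/\2: \1/p'
}
```

Run `simulator_names`, then use one of the names in your request. To boot a device yourself first, pass its name to `xcrun simctl boot`, for example `xcrun simctl boot "iPhone 17"`.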

### Open the simulator pane yourself

Once the session has a simulator attached or Claude Code detects iOS app work, select **iOS Simulator** in the session's title bar or [side panel](/docs/en/desktop#arrange-your-workspace).

If the pane isn't showing a device yet, click **Attach simulator**, or click the arrow next to it to pick a specific device; picking a shut-down device boots it. If Xcode or its simulators are missing, the pane shows the setup steps instead and checks them off as you complete them.

### Test your iOS app from Projects

In [Projects](/docs/en/claude-projects), Claude works in the cloud by default, but the simulator runs on your Mac. [Remote Control](/docs/en/remote-control) lets Claude [work on your Mac](/docs/en/claude-projects#run-a-thread-on-your-own-computer) instead, so it can test your app there.

You need Claude Desktop v19.28495.0 or later in addition to the iOS Simulator pane's [requirements](#requirements). On Team and Enterprise plans, [Remote Control must be on for your organization](/docs/en/remote-control#requirements).

To test your app from a project, set up Remote Control on your Mac, then ask Claude to use it:

**1. Turn on Remote Control**

In Claude Desktop, open **Settings > Code** and set the [Remote Control dropdown](/docs/en/desktop#choose-what-remote-control-does) to either **Continue and start new sessions** or **Only start new sessions**.

**2. Add your app's folder**

To let Claude edit files and run commands in your app's folder, add it to the **Folders** list in **Settings > Code**.

**3. Open a project in Claude Desktop**

In the sidebar of Claude Desktop's **Code** tab, select **Projects** and [open or create a project](/docs/en/claude-projects#start-a-new-project-from-scratch).

**4. Ask Claude to test your app**

In the project's conversation, say what to test and tell Claude to use Remote Control, as in this example:

```text
Using Remote Control on my Mac, build the app and run it in the simulator to check the onboarding flow.
```

If Claude asks to [work in your app's folder](/docs/en/claude-projects#run-a-thread-on-your-own-computer), allow it.

**5. Watch your app in the iOS Simulator pane**

Claude tests your app in a separate session, called a thread. When the thread appears in the conversation, click it. If you don't see the simulator pane, select **iOS Simulator** from the **⋯** menu in the thread's header.

## Control the simulator yourself

The simulator pane is interactive, not just a viewer. While Claude works, or between tasks, you can:

* Tap and swipe on an iPhone or iPad by clicking and dragging on the device screen
* Press hardware buttons on an iPhone or iPad with the same shortcuts as Apple's Simulator app: **Cmd+Shift+H** for Home, **Cmd+L** to lock, **Cmd+Up Arrow** and **Cmd+Down Arrow** for volume
* Rotate an iPhone or iPad a quarter turn clockwise with the pane's rotate button or **Cmd+Right Arrow**
* Switch which device the pane shows by clicking the device's name at the top of the pane and selecting another device. The list shows each simulator's OS version and whether it's booted
* Save a screenshot or a screen recording to your Desktop with the pane's capture buttons, or with **Cmd+S** for a screenshot and **Cmd+R** for a recording
* Stop streaming a device without shutting it down by clicking the device's name at the top of the pane and selecting **Detach simulator**, which returns the pane to its **Attach simulator** state

If the pane's **View** menu lists **Frame rate** and **Resolution**, use them to tune the video stream from the simulator. Lower either setting if the pane strains your Mac. Both settings change how the pane displays the device, not how the app runs.

To show Claude which element of your app's screen you mean, such as a button or a label, add the element to your message. These steps require Claude Desktop v18.58791.0 or later:

1. In the controls under the device, click the **Select element** button. If the pane is too narrow to show the button, open the **More actions** menu under the device and click the **Select element** option.
2. Click the element on the device screen, then click the **Add to chat** button in the card that opens.
3. To tap and swipe in the app again, click the **Select element** button or menu option a second time.

When you send your message, Claude receives details of each element you added, such as a picture of it and its accessibility label and value.

You and Claude drive the same device, so your taps change the app state Claude sees. To have Claude check a specific screen, tap through to it, then ask. While Claude is driving the device, the pane shows a **Claude is using this device** badge above the screen; hold off tapping until the badge clears, so the result reflects the app rather than your input.

### Minimize or close the simulator pane

You can minimize or close the simulator pane, and Claude can still use the device either way.

* If you minimize the pane, the device stays in view at a small size. To minimize the pane or expand it again, see [Minimize a pane](/docs/en/desktop#minimize-a-pane).
* If you close the full-size or minimized pane, the device stays attached and running unless it goes [unused long enough to shut down](#when-simulators-shut-down). To show the device again, [reopen the pane](#open-the-simulator-pane-yourself).

## Turn on iOS services in a simulator

To save memory, Claude Code Desktop can turn off unused iOS services such as iCloud and push notifications when it boots an iPhone or iPad simulator. Most of these services turn on automatically when an installed app needs them. This feature requires Claude Desktop v19.28495.0 or later.

If your app needs a service that's still off, you can turn it on in these ways:

* **One service**: open **Device > iOS services** in the simulator pane or click the **Some services off** button if you see it. Then select the service.
* **Every service in one simulator**: open **Device > iOS services** and select **Turn all on**.
* **Every service in all simulators**: in the desktop app, open **Settings > Code** or **Settings > Claude Code**, whichever you see. Then turn off the **Save simulator memory** toggle.

If a service shows **On at next start** in the **iOS services** menu, restart the simulator to use it.

## How sessions manage devices

When you run [parallel sessions](/docs/en/desktop#work-in-parallel-with-sessions), the simulator Claude uses in each one depends on whether your prompt names a simulator:

* **Your prompt doesn't name one**: Claude picks a running simulator that no other session is using. Once Claude finishes responding in one session, another session can install its build on the same simulator. Skipping a simulator that another session is using requires Claude Desktop v18.35363.0 or later.
* **Your prompt names one**: if another session is using that simulator, Claude uses it anyway. To give each session its own simulator, name a different one in each session's prompt, such as iPhone 17 and iPhone 17 Pro.

### When every running simulator is in use

If other sessions are using every running simulator, what happens next depends on a limit of about one running simulator per 8 GB of your Mac's memory. A simulator with [some iOS services off](#turn-on-ios-services-in-a-simulator) counts as half a simulator.

Depending on that limit, Claude does one of the following:

* **Below the limit**: Claude boots another simulator.
* **At the limit**: Claude boots a shut-down simulator that you named, or one whose device model or iOS version the task needs. Otherwise, Claude does other work, and if no running simulator comes free in the meantime, it asks you before booting another.

Asking at the limit requires Claude Desktop v18.35363.0 or later.
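
The arithmetic behind the limit can be sketched as follows. The limit is approximate, and the `simulator_limit_status` function is hypothetical rather than the app's own logic.

```bash
# Hypothetical helper: compares running simulators against the memory limit.
# $1: Mac memory in GB
# $2: running simulators with every iOS service on
# $3: running simulators with some iOS services off
simulator_limit_status() {
  # Count in halves to stay in integer math.
  # The limit is about one simulator (two halves) per 8 GB.
  limit_halves=$(( $1 / 4 ))
  load_halves=$(( 2 * $2 + $3 ))

  if [ "$load_halves" -lt "$limit_halves" ]; then
    echo "below the limit"
  else
    echo "at the limit"
  fi
}

simulator_limit_status 16 1 1   # prints "below the limit" (1.5 of 2)
simulator_limit_status 16 2 0   # prints "at the limit" (2 of 2)
```

To get your Mac's memory in GB for the first argument, run `echo $(( $(sysctl -n hw.memsize) / 1073741824 ))`.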

### When simulators shut down

Claude Code Desktop shuts down the simulators it booted once they're no longer in use:

* When you quit the app
* When you archive every session that attached the simulator
* 10 minutes after you detach a device from its pane
* After about 60 minutes without use, once Claude is idle in every local session. A pane showing the device on screen counts as use. This idle shutdown requires Claude Desktop v19.9903.0 or later.
  * If attached devices reach one per 8 GB of your Mac's memory, any but the most recently used one can shut down after about 10 minutes without use. A simulator with [some iOS services off](#turn-on-ios-services-in-a-simulator) counts as half a device.

If Device Hub or Apple's Simulator app is running at any of these times, Claude Code Desktop leaves the devices it booted running. If only Device Hub was running, the devices shut down after Device Hub quits, as long as Claude Code Desktop is still open. If Apple's Simulator app was running, or you quit Claude Code Desktop before Device Hub quits, Claude Code Desktop doesn't shut them down.
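
These exceptions can be sketched as a small decision function. It only models the rules described on this page; the `shutdown_outcome` name and its yes/no arguments are hypothetical.

```bash
# Hypothetical model: what happens to a device Claude Code Desktop booted
# when one of the shutdown conditions is met. Each argument is "yes" or "no".
# $1: Apple's Simulator app is running
# $2: Device Hub is running
# $3: Claude Code Desktop is still open when Device Hub quits
shutdown_outcome() {
  if [ "$1" = yes ]; then
    echo "left running"
  elif [ "$2" = yes ] && [ "$3" = yes ]; then
    echo "shut down after Device Hub quits"
  elif [ "$2" = yes ]; then
    echo "left running"
  else
    echo "shut down"
  fi
}

shutdown_outcome no yes yes   # prints "shut down after Device Hub quits"
shutdown_outcome yes no yes   # prints "left running"
```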

Devices you boot outside Claude Code Desktop, such as in Apple's Simulator app or in Device Hub, aren't shut down automatically. To shut down the attached device right away, click the device's name at the top of the pane and select the **Shut down** item, for example **Shut down iPhone 17**.
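
For a device that stays running, one option is to shut it down from Terminal by its UDID. This is a minimal sketch, assuming `xcrun simctl list devices` prints each device as `Name (UDID) (State)`; the `shutdown_if_booted` function is hypothetical.

```bash
# Hypothetical helper: shuts down the simulator with UDID $1 if it's booted.
# Assumption: a booted device's line contains "(UDID)" and "(Booted)".
shutdown_if_booted() {
  if xcrun simctl list devices | grep -F "($1)" | grep -qF '(Booted)'; then
    xcrun simctl shutdown "$1" && echo "shut down $1"
  else
    echo "$1 is not booted"
  fi
}
```

Targeting one UDID avoids stopping a simulator that another session is using, which `xcrun simctl shutdown all` would do.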

## Grant Claude access to a device

Outside [Bypass permissions mode](#simulator-access-in-bypass-permissions-mode), Claude asks for your consent before it first controls a device. To take away Claude's simulator tools, [turn off simulator access](#turn-off-simulator-access).

When you give Claude access to a device, Claude can receive screenshots of it and app debugging data, such as the text of the elements on its screen.

### Allow a device the first time

The first time Claude uses a simulator, the desktop app asks you to allow it, though the app [might not ask in Bypass permissions mode](#simulator-access-in-bypass-permissions-mode). The consent covers controlling that device and taking screenshots of it. Claude's screenshots of the device are sent to Anthropic and kept under your normal conversation retention settings, so don't sign in to real accounts on a device Claude uses.

After you allow a device, Claude's actions on it, such as tapping, typing, and taking screenshots, run without prompts. Launching the app still follows your [permission mode](#actions-that-follow-your-permission-mode), so you approve it when that mode requires approval.

### Simulator access in Bypass permissions mode

In Bypass permissions mode, Claude might control a simulator and [take screenshots of it](#allow-a-device-the-first-time) without asking first. To have Claude ask before it uses a simulator that you haven't [explicitly allowed](#allow-a-device-the-first-time), switch to a [permission mode](/docs/en/desktop#choose-a-permission-mode) such as **Manual**.

### Use a device without giving Claude access

To use a device yourself without giving Claude access, click **Attach simulator** in the simulator pane. On the permission screen that opens, your next step depends on which button you see:

* If you see the **Always allow** button, click **Cancel** beside it.
* If you see the **Continue** button, click it, then click **Cancel** in the dialog that follows.

The device attaches and works for your own taps, and Claude's access stays off at least until you restart the desktop app. In [Bypass permissions mode](#simulator-access-in-bypass-permissions-mode), Claude might use the device without asking after you restart the desktop app. To give Claude access, click **Let Claude use it** in the pane.

### Actions that follow your permission mode

Unless [strict sandbox mode blocks them](#test-your-app-with-strict-sandbox-mode-on), three actions follow your session's [permission mode](/docs/en/permissions#permission-modes) even after you allow a device:

* Opening a URL on the device, for example to test a deep link or load a page in the device's Safari, because a URL can carry data off the device.
* Building the app, because `xcodebuild` runs your project's build scripts on your Mac. Checking on a build already in progress doesn't prompt.
* Installing and launching the app, because Claude can run any app it names, not only the one you're building.
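
To see why these three actions get separate treatment, it can help to compare them with rough command-line equivalents. This sketch isn't what Claude's simulator tools necessarily run. The scheme, bundle ID, and function names are hypothetical, and it assumes a Debug build whose app name matches the scheme.

```bash
device="iPhone 17"              # A booted simulator
scheme="MyApp"                  # Hypothetical scheme and app name
bundle_id="com.example.MyApp"   # Hypothetical bundle ID

# Building runs the project's build scripts on your Mac.
build_app() {
  xcodebuild -scheme "$scheme" -configuration Debug \
    -destination "platform=iOS Simulator,name=$device" \
    -derivedDataPath build build
}

# Installing and launching accept any app path and bundle ID you pass.
install_and_launch() {
  xcrun simctl install "$device" \
    "build/Build/Products/Debug-iphonesimulator/$scheme.app" &&
    xcrun simctl launch "$device" "$bundle_id"
}

# Opening a URL hands it to the device, so its contents can leave the device.
open_url() {
  xcrun simctl openurl "$device" "$1"
}
```

For example, `build_app && install_and_launch && open_url "myapp://settings"` builds the app, runs it, and tests a hypothetical deep link.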

### Test your app with strict sandbox mode on

If [Bash sandboxing](/docs/en/sandboxing) and [strict sandbox mode](/docs/en/sandbox-setup#turn-off-the-retry-with-strict-sandbox-mode) are on in your [user, project, or local settings](/docs/en/settings#find-or-create-your-settings-files), Claude's simulator tools refuse the [build, run, and open URL actions](#actions-that-follow-your-permission-mode). Those actions are blocked because they would run on your Mac outside the sandbox.

To keep testing with strict sandbox mode on, run your app on a simulator from Xcode, then ask Claude to tap, type, and take screenshots on that simulator.

To let Claude build and run your app, turn strict sandbox mode off, which also lets Claude [retry shell commands outside the sandbox](/docs/en/sandbox-setup#the-unsandboxed-retry-escape-hatch):

1. In the desktop app, open **Settings > Code** or **Settings > Claude Code**, whichever you see, and turn off the **Strict sandbox mode** toggle. This changes your user settings, which apply across your projects.
2. Remove `"allowUnsandboxedCommands": false` from the `sandbox` object in any user, project, or local settings file that still sets it. If you commit that edit to `.claude/settings.json`, it also applies to your teammates.
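
To find the files that still need the edit in step 2, you could search them from Terminal. This sketch assumes user settings are in `~/.claude/settings.json`, local settings are in `.claude/settings.local.json`, and the key and its value are on one line. The function name is hypothetical.

```bash
# Hypothetical helper: prints each settings file that sets the key to false.
# $1: project folder, defaulting to the current folder
find_strict_sandbox_settings() {
  project=${1:-.}
  # Assumption: these are the user, project, and local settings paths.
  for file in "$HOME/.claude/settings.json" \
              "$project/.claude/settings.json" \
              "$project/.claude/settings.local.json"; do
    # -s keeps grep quiet about files that don't exist.
    if grep -qsE '"allowUnsandboxedCommands"[[:space:]]*:[[:space:]]*false' "$file"; then
      echo "$file"
    fi
  done
}
```

Run `find_strict_sandbox_settings` from your project folder. It only reports files, so you can edit each one by hand and keep the JSON valid.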

### Turn off simulator access

To take away Claude's simulator tools, turn off simulator access in the desktop app's settings.

If the simulator pane shows "Claude's iOS Simulator tools are turned off by your organization.", your organization set one of these settings:

* If your organization requires the [sandbox](/docs/en/sandboxing) in managed settings, Claude's simulator tools [can be off](#keep-simulator-tools-on-with-a-required-sandbox) on Claude Desktop v5.1231.0 or later. You can still tap in the simulator pane yourself.
* If your organization sets Claude Desktop's [`allowedWorkspaceFolders`](https://claude.com/docs/third-party/claude-desktop/configuration#allowedworkspacefolders) policy on the Mac, Claude's simulator tools are off on Claude Desktop v5.1231.0 or later.
* If your organization sets the `disableMobileSimulatorTools` [managed setting](/docs/en/desktop#managed-settings), Claude's simulator tools are blocked. The simulator pane stays usable for your own taps, and you can't override the setting from within the app.

To turn Claude's simulator tools back on, ask your administrator to remove whichever of these settings your organization set. If you're the administrator and you require the sandbox, you can instead [keep simulator tools on with a required sandbox](#keep-simulator-tools-on-with-a-required-sandbox).

If the pane shows "The simulator isn't available while the full VM sandbox is required.", your organization set the `requireCoworkFullVmSandbox` policy key. That key disables the simulator pane and Claude's simulator tools until your administrator removes the key.

### Turn off simulators in Organization settings

On Team and Enterprise plans, an [Owner](/docs/en/server-managed-settings#access-control) who sees the **Mobile simulators** toggle can turn off the iOS Simulator pane and Claude's simulator tools for the organization:

1. Go to [**Organization settings > Claude Code**](https://claude.ai/admin-settings/claude-code).
2. Turn off the **Mobile simulators** toggle.
3. Have members quit and reopen Claude Desktop to apply the change right away.

If a member doesn't reopen the app, Claude's simulator tools turn off when Claude Desktop next checks for the change, about once an hour.

With the toggle off, Claude can still run shell commands such as `xcodebuild` and `xcrun simctl`.
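
As a rough illustration of what stays possible through the shell, this sketch launches an installed app on the booted simulator and saves a screenshot. The `capture_app` function and the fixed two-second wait are assumptions for the example.

```bash
# Hypothetical helper: launches an app and screenshots the booted simulator.
# $1: bundle ID of an installed app
# $2: output image path
capture_app() {
  xcrun simctl launch booted "$1" &&
    sleep 2 &&   # Assumption: two seconds is enough for the first screen to draw
    xcrun simctl io booted screenshot "$2"
}
```

For example, `capture_app com.example.MyApp launch.png` uses a hypothetical bundle ID and writes `launch.png` to the current folder.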

### Keep simulator tools on with a required sandbox

If you require the [sandbox](/docs/en/sandboxing) in managed settings, Claude's iOS Simulator tools can be off on Claude Desktop v5.1231.0 or later. On those versions, the tools are off when you set both `sandbox.enabled: true` and `sandbox.allowUnsandboxedCommands: false` in either of these places:

* **On claude.ai**: [server-managed settings](/docs/en/server-managed-settings) that the desktop app has fetched
* **On the Mac**: the `com.anthropic.claudecode` [MDM profile](/docs/en/managed-settings#where-each-mechanism-stores-the-policy), or the [managed settings file](/docs/en/managed-settings#where-each-mechanism-stores-the-policy) when no such profile [sets a policy key](/docs/en/managed-settings#how-claude-code-combines-managed-sources)

To turn the tools back on and still require the sandbox, set [`allowMobileSimulatorToolsOutsideSandbox`](/docs/en/settings-reference#allowmobilesimulatortoolsoutsidesandbox) to `true` in each place where you set both `sandbox` keys. The desktop app checks claude.ai and the Mac separately.

> [!WARNING]
>
> The build scripts and apps that Claude runs with the simulator tools run on the Mac outside the sandbox.

If you set `disableMobileSimulatorTools` to `true`, or `allowedWorkspaceFolders` on the Mac, remove whichever you set: the tools stay off while either is set, even with `allowMobileSimulatorToolsOutsideSandbox`.
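
The way these settings combine can be sketched as a decision function. It models only the rules in this section, leaving out the **Mobile simulators** toggle and `requireCoworkFullVmSandbox`. The function name and argument format are hypothetical.

```bash
# Hypothetical model of whether Claude's simulator tools are on or off.
# $1: "yes" if disableMobileSimulatorTools is true
# $2: "yes" if allowedWorkspaceFolders is set on the Mac
# Remaining arguments: one "required:allowed" pair per place (claude.ai, the Mac).
#   required = both sandbox keys are set there
#   allowed  = allowMobileSimulatorToolsOutsideSandbox is true there
simulator_tools_state() {
  if [ "$1" = yes ] || [ "$2" = yes ]; then
    echo off
    return
  fi
  shift 2
  # Each place is checked separately, so one place without the key turns tools off.
  for place in "$@"; do
    if [ "$place" = "yes:no" ]; then
      echo off
      return
    fi
  done
  echo on
}

simulator_tools_state no no yes:yes yes:no    # prints "off"
simulator_tools_state no no yes:yes yes:yes   # prints "on"
```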

This `managed-settings.json` keeps the required sandbox and turns Claude's simulator tools back on:

```json managed-settings.json
{
  "sandbox": {
    "enabled": true,
    "allowUnsandboxedCommands": false
  },
  "allowMobileSimulatorToolsOutsideSandbox": true
}
```

On each Mac, have the user quit and reopen Claude Desktop so it reloads managed settings.

To confirm the change, have a developer open the simulator pane and ask Claude to build and run their app.

If the pane still shows "Claude's iOS Simulator tools are turned off by your organization." after a restart, check for a misconfiguration, for example:

* You require the sandbox in server-managed settings and on the Mac, and you set the key in only one. Add it to both.
* You set the key in the managed settings file on a Mac whose MDM profile sets a policy key. Move it to the profile.
* You set the key to the string `"true"`. Use the Boolean `true`.
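
To rule out the string-versus-Boolean mistake in a managed settings file, a quick text check may be enough. This sketch assumes the key and its value are on one line, and it doesn't inspect MDM profiles or server-managed settings. The `check_allow_key` function is hypothetical.

```bash
# Hypothetical helper: reports how the key is set in the JSON file at $1.
check_allow_key() {
  # Assumption: the key and its value appear on the same line.
  key='"allowMobileSimulatorToolsOutsideSandbox"[[:space:]]*:[[:space:]]*'

  if grep -qE "${key}true" "$1"; then
    echo "ok: Boolean true"
  elif grep -qE "${key}\"true\"" "$1"; then
    echo "fix: remove the quotes around true"
  else
    echo "fix: the key is not set to true"
  fi
}
```

Run `check_allow_key` with the path to the Mac's `managed-settings.json` as its argument.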

## Test your app on an iPhone Duo

You can test your app on an iPhone Duo simulator in the simulator pane and fold the device into each of its poses: closed, half open, and open. To test on one, you need:

* Claude Desktop v4.29.0 or later, which is newer than the v1.24012.0 that the simulator pane itself requires. To update, open **Claude > Check for Updates…**, then restart the app.
* Xcode 27.1 or later with its iOS simulator runtime, which includes the iPhone Duo simulator. For Xcode 27.1, that runtime is iOS 27.1. If it's missing, [download it from Xcode's Components settings](https://developer.apple.com/documentation/xcode/downloading-and-installing-additional-xcode-components). If you have more than one Xcode installed, [select Xcode 27.1 or later](#choose-which-xcode-the-simulator-pane-uses).
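
You can check the Xcode side of these requirements from Terminal. This sketch assumes `xcodebuild -version` starts with a line such as `Xcode 27.1` and that `xcrun simctl list runtimes` prints lines that start with the platform and version. It looks for the iOS 27.1 runtime specifically, and the function name is hypothetical.

```bash
# Hypothetical helper: checks the selected Xcode and the iOS 27.1 runtime.
check_duo_tooling() {
  # Succeeds when the version on the first line is 27.1 or later.
  if xcodebuild -version | awk '
      NR == 1 { split($2, v, /\./); ok = (v[1] + 0 > 27 || (v[1] + 0 == 27 && v[2] + 0 >= 1)) }
      END { exit !ok }'; then
    echo "Xcode: ok"
  else
    echo "Xcode: select 27.1 or later"
  fi

  # Assumption: you're on Xcode 27.1, whose matching runtime is iOS 27.1.
  if xcrun simctl list runtimes | grep -q '^iOS 27\.1 '; then
    echo "iOS 27.1 runtime: ok"
  else
    echo "iOS 27.1 runtime: missing"
  fi
}
```

On a later Xcode, change the runtime version in the `grep` pattern to the one that Xcode uses.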

To open an iPhone Duo in the pane, name it in your request or [switch the pane to it yourself](#control-the-simulator-yourself). If the list of devices doesn't include an iPhone Duo yet, select **Add simulator…** at the end of that list and choose an iPhone Duo device type.

For example, to have Claude check one screen of your app in each pose:

```text
Run the app on the iPhone Duo simulator and check the settings screen closed, half open, and open.
```

### Fold an iPhone Duo

* **Fold it yourself**: click one of the three pose buttons next to the rotate button. Hold the pointer over one to see its name: **Closed**, **Half open**, or **Open**. For an angle between those poses, move the pointer over the pose buttons, then drag the slider that appears above them.
* **Ask Claude to fold it**: ask for one of the three poses, or for a half-open hinge angle from 1 to 179 degrees.

### When Claude asks to export Xcode agent skills

Before a layout check on an iPhone Duo, Claude may ask whether to export Xcode's agent skills to your [personal skills folder](/docs/en/skills#where-skills-live). These skills come with Xcode to guide coding agents, and once they're in that folder, Claude Code loads them in your other projects too. They include a skill for getting your app's layout ready for the iPhone Duo.

## Test a tvOS or visionOS app

You can test a tvOS app on an Apple TV simulator, or a visionOS app on an Apple Vision Pro simulator, in the simulator pane. In addition to the pane's [requirements](#requirements), you need the following:

* Claude Desktop v18.35363.0 or later. If you see an error that ends in `isn’t supported. Use an iPhone or iPad simulator instead.`, open **Claude > Check for Updates…** to update, then restart Claude Desktop.
* The tvOS simulator runtime for an Apple TV, or the visionOS simulator runtime for an Apple Vision Pro. If it's missing, [download it from Xcode's Components settings](https://developer.apple.com/documentation/xcode/downloading-and-installing-additional-xcode-components).
* An Apple TV or Apple Vision Pro simulator. If you don't have one, [create it in Device Hub](https://developer.apple.com/documentation/xcode/managing-your-simulated-and-physical-devices-in-device-hub) on Xcode 27, or under **Window > Devices and Simulators** on Xcode 26 and earlier. From the **Add simulator…** item in the pane's device list, you can create only iOS simulators.
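
To confirm that both the runtime and a simulator exist, you could run a check like this one. It assumes runtime lines start with the platform name and that your simulators keep names containing `Apple TV` or `Apple Vision Pro`. The `check_platform` function is hypothetical.

```bash
# Hypothetical helper: checks for a platform's runtime and a matching simulator.
# $1: platform name, such as tvOS or visionOS
# $2: text expected in the simulator's name (assumption: a default-style name)
check_platform() {
  if xcrun simctl list runtimes | grep -q "^$1 "; then
    echo "$1 runtime: ok"
  else
    echo "$1 runtime: missing"
  fi

  if xcrun simctl list devices available | grep -qF "$2"; then
    echo "$2 simulator: ok"
  else
    echo "$2 simulator: missing"
  fi
}
```

Run `check_platform tvOS "Apple TV"` for a tvOS app, or `check_platform visionOS "Apple Vision Pro"` for a visionOS app.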

To open an Apple TV or Apple Vision Pro simulator in the pane, tell Claude which simulator to use when you ask it to run your app.

For example, this prompt asks Claude to build a tvOS app and check it on an Apple TV simulator:

```text
Build the app, run it on the Apple TV simulator, and check the settings screen.
```

You can also [use the pane's controls](#control-the-simulator-yourself) to switch to an Apple TV or Apple Vision Pro simulator, save screenshots and recordings of it, and detach it.

### Control an Apple TV

To control your tvOS app on an Apple TV simulator, click the buttons on the remote next to the TV screen in the simulator pane. To use your keyboard, click the TV screen first. Press the arrow keys to move, **Return** to select, and **Esc** to go back. Select a text field and type to enter text.

To test swipe and long-press gestures, use a physical Apple TV.

### Control an Apple Vision Pro

To use your visionOS app on an Apple Vision Pro simulator, click the simulator's screen in the simulator pane to tap, and type to enter text. Click and hold to pinch and hold, and drag to pinch and drag. To open Home View, click **Home** under the screen. To test a two-handed zoom, ask Claude to zoom.

To look around or move through the simulated room, click an arrow on the **Look** or **Move** pad next to the simulator's screen, or use your mouse or keyboard:

| Action | Mouse | Keyboard, after you click the screen |
| :- | :- | :- |
| Look around | Right-drag or **Control**-drag on the screen | **Option** with an arrow key |
| Move forward, back, or sideways | Scroll on the screen | **Option+Shift** with an arrow key |

To return to the starting view, click the **Reset view** arrow between the **Look** and **Move** pads.

Claude can tap and type in your app, but it can't look around or move through the room. If your app's window is out of view, look or move until you see it, then ask Claude to check the app.

## Limitations

Claude drives simulated devices only and can't control a physical iPhone or iPad. To test on one, run the app on it from Xcode yourself, then describe what you see or attach a screenshot to the conversation for Claude to work from.

## Troubleshooting

### The simulator pane doesn't open when Claude runs the app

Claude may not have recognized that you wanted to run or test the app, or the simulator tooling may be missing. Check the following:

* State the goal explicitly, for example "run the app in the iOS Simulator and tap through the signup flow".
* Confirm Xcode and the iOS simulators are installed and that you're using a [recommended Xcode version](#requirements).
* If your organization manages Claude Code, the [simulator tools may be disabled by policy](#turn-off-simulator-access). If an Owner [turned off simulators](#turn-off-simulators-in-organization-settings), ask them to turn the **Mobile simulators** toggle back on, then quit and reopen Claude Desktop.
* If you're in an Enterprise organization that has a HIPAA configuration enabled, or you use a [third-party provider](/docs/en/third-party-integrations), the simulator pane isn't available to you.
* The simulator pane requires Claude Desktop v1.24012.0 or later. Open **Claude > Check for Updates…**, then restart the app.

### The simulator pane says no simulators were found

Xcode is installed but has no iOS simulators to list. The simulator pane shows the setup steps to follow and checks them off as each one completes. To install the missing piece manually, download the iOS simulator runtime from Xcode's settings, or run `xcodebuild -downloadPlatform iOS`.
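
To download the runtime only when it's missing, you could wrap that command in a check. This is a minimal sketch, assuming `xcrun simctl list runtimes` prints installed iOS runtimes on lines that start with `iOS`; the `ensure_ios_runtime` name is hypothetical.

```bash
# Hypothetical helper: downloads the iOS simulator runtime if none is listed.
ensure_ios_runtime() {
  # Assumption: an installed runtime's line starts with "iOS ".
  if xcrun simctl list runtimes | grep -q '^iOS '; then
    echo "iOS runtime already installed"
  else
    xcodebuild -downloadPlatform iOS
  fi
}
```

Run `ensure_ios_runtime` in Terminal. Both commands use the Xcode that `xcode-select` points at.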

## See also

* [Computer use in Desktop](/docs/en/desktop#let-claude-use-your-computer): screen control for apps without a dedicated pane
* [Computer use from the CLI](/docs/en/computer-use): how the CLI reaches the iOS Simulator
* [Run a session in its own worktree](/docs/en/desktop#run-a-session-in-its-own-worktree): how sessions isolate changes
* [Get started with Claude Code Desktop](/docs/en/desktop-quickstart)