# Claude Desktop on Linux (beta)
Source: https://code.claude.com/docs/en/desktop-linux

Install and update the Claude desktop app on Ubuntu and Debian

> [!NOTE]
>
> Linux support for the Claude desktop app is in beta.

The desktop app on Linux gives you Chat, [Cowork](#cowork-requirements), and Claude Code. In the app, Claude Code includes parallel sessions, visual diff review, an integrated terminal and editor, and live app preview. See [Use Claude Code Desktop](/docs/en/desktop) for the feature reference.

## Requirements

* A Debian-based distribution: Ubuntu 22.04 or later, or Debian 12 or later
* x86_64 or arm64

Other Debian-based distributions that meet these requirements may work but aren't officially tested. On distributions that aren't Debian-based, such as Fedora or Arch, run the [CLI](/docs/en/setup#system-requirements) instead. If you work on Windows with WSL 2, install the Windows desktop app and run sessions inside your distribution; see [Claude Code Desktop in WSL](/docs/en/desktop-wsl).
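
To check a machine against these requirements, you can use a minimal sketch like this one. The `version_at_least` and `check_platform` names and their messages are hypothetical. It assumes your distribution sets `ID` and `VERSION_ID` in `/etc/os-release`, and that `uname -m` prints `aarch64` on arm64.

```bash theme={null}
# Hypothetical helper: succeed when version $1 is at least version $2.
version_at_least() {
  [ "$(printf '%s\n%s\n' "$2" "$1" | sort -V | head -n 1)" = "$2" ]
}

# Hypothetical helper: classify a distribution ID ($1), release ($2), and CPU ($3).
check_platform() {
  case "$3" in
    x86_64|aarch64) ;;
    *) echo "unsupported architecture: $3"; return ;;
  esac
  case "$1" in
    ubuntu) min=22.04 ;;
    debian) min=12 ;;
    *) echo "not Ubuntu or Debian: $1"; return ;;
  esac
  if [ -z "$2" ]; then
    echo "release unknown: $1"
  elif version_at_least "$2" "$min"; then
    echo "supported"
  else
    echo "release too old: $1 $2"
  fi
}

# Read os-release in a subshell so its variables don't leak into your session.
if [ -r /etc/os-release ]; then
  ( . /etc/os-release; check_platform "${ID:-unknown}" "${VERSION_ID:-}" "$(uname -m)" )
fi
```

Debian derivatives report their own `ID`, so the sketch flags them as not Ubuntu or Debian even when the app may work there.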

### Cowork requirements

Cowork is the part of the desktop app for [longer agentic work](https://claude.com/docs/cowork/overview). On Linux, Cowork runs those tasks in a virtual machine that the desktop app hosts with QEMU and KVM. To use Cowork, your machine needs:

* **Hardware virtualization**: turned on in your firmware settings. Without it, Cowork reports "Cowork requires hardware virtualization (KVM)".
* **QEMU and UEFI firmware**: `qemu-system-x86`, `ovmf`, and `virtiofsd` on x86_64, or `qemu-system-arm`, `qemu-efi-aarch64`, and `virtiofsd` on arm64. `apt install claude-desktop` installs them by default as recommended packages. If you installed with `--no-install-recommends`, or your system is a minimal image that skips recommended packages, Cowork reports "Cowork requires QEMU" and shows the `apt install` command to run. Ubuntu 22.04 has no `virtiofsd` package; the app uses a bundled copy there.
* **Access to `/dev/kvm`**: add your user to the `kvm` group with `sudo usermod -aG kvm $USER`, then log out and back in. Some desktop environments grant the logged-in user access to `/dev/kvm` without the group, but Cowork also needs `/dev/vhost-vsock`, which only `kvm` group members can open. Join the group even if `/dev/kvm` already works for you.
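
You can approximate these checks yourself before launching the app. This is a rough sketch, not the check the app runs; the function names and messages are hypothetical, while the package names and device paths come from the list above.

```bash theme={null}
# Hypothetical helper: print the packages Cowork needs for a dpkg architecture.
cowork_packages() {
  case "$1" in
    amd64) echo "qemu-system-x86 ovmf virtiofsd" ;;
    arm64) echo "qemu-system-arm qemu-efi-aarch64 virtiofsd" ;;
    *) return 1 ;;
  esac
}

# Hypothetical helper: succeed when group $1 is in the space-separated list $2.
in_group() {
  case " $2 " in
    *" $1 "*) return 0 ;;
    *) return 1 ;;
  esac
}

# Hypothetical helper: print one line for each requirement that isn't met.
cowork_preflight() {
  arch=$(dpkg --print-architecture) || return 1
  pkgs=$(cowork_packages "$arch") || { echo "unsupported architecture: $arch"; return 1; }
  for pkg in $pkgs; do
    if ! dpkg-query -W -f='${Status}' "$pkg" 2>/dev/null | grep -q 'ok installed'; then
      echo "missing package: $pkg"
    fi
  done
  # id -nG lists the groups active in this session, not ones added since login.
  in_group kvm "$(id -nG)" || echo "this session is not in the kvm group"
  for dev in /dev/kvm /dev/vhost-vsock; do
    if [ ! -r "$dev" ] || [ ! -w "$dev" ]; then
      echo "no read/write access to $dev"
    fi
  done
}
```

Run `cowork_preflight`; no output means the sketch found nothing missing. On Ubuntu 22.04, ignore the `virtiofsd` line because the app uses its bundled copy.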

The app checks these requirements once, at launch: restart it after installing packages, and log out and back in after joining the group. If `/dev/vhost-vsock` is missing and your running kernel has no module directory under `/lib/modules`, Cowork reports that the kernel lacks the virtualization support it needs and that you can't add that support manually. This combination is common on ChromeOS and in container-based Linux environments.
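
To see whether your machine hits that combination, try this minimal sketch. The `vsock_status` name and its messages are hypothetical, and it assumes the running kernel's module directory is `/lib/modules/$(uname -r)`.

```bash theme={null}
# Hypothetical helper: $1 is the device path, $2 is the kernel's module directory.
vsock_status() {
  if [ -e "$1" ]; then
    echo "device present"
  elif [ -d "$2" ]; then
    echo "device missing; try loading the vhost_vsock module"
  else
    echo "device missing and no module directory for this kernel"
  fi
}

# Assumption: modules for the running kernel live under /lib/modules/<release>.
vsock_status /dev/vhost-vsock "/lib/modules/$(uname -r)"
```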

## Install

Install from Anthropic's apt repository so that updates arrive through your system's regular package updates. Open a terminal and run the commands in each step.

**1. Add Anthropic's apt repository**

This step downloads the signing key with `curl` and verifies it with `gpg`. Fresh Debian and Ubuntu installations may not include these tools. If either command reports `command not found`, install both first:

```bash theme={null}
sudo apt install curl gnupg
```

Download Anthropic's signing key:

```bash theme={null}
sudo curl -fsSLo /usr/share/keyrings/claude-desktop-archive-keyring.asc https://downloads.claude.ai/claude-desktop/key.asc
```

The command prints nothing when it succeeds and a `curl:` error when it doesn't. A missing or wrong key makes `apt update` fail later with `NO_PUBKEY BAA929FF1A7ECACE`, so confirm the key downloaded and belongs to Anthropic before continuing:

```bash theme={null}
gpg --show-keys /usr/share/keyrings/claude-desktop-archive-keyring.asc
```

The only fingerprint `gpg` prints should be `31DDDE24DDFAB679F42D7BD2BAA929FF1A7ECACE`. If it prints one of these errors instead, fix the cause and rerun the `gpg` command:

* **`No such file or directory` or `no valid OpenPGP data found`**: the download failed or returned the wrong content. Confirm your network can reach `downloads.claude.ai`, then rerun the download command.
* **`Permission denied`**: your system saved the key so that only root can read it. Because apt reads the key as a non-root user, `apt update` would fail with `is not signed`. Make the key readable by all users:

  ```bash theme={null}
  sudo chmod a+r /usr/share/keyrings/claude-desktop-archive-keyring.asc
  ```
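
If you script the setup, you can compare the fingerprint automatically instead of reading it. This sketch parses gpg's machine-readable `--with-colons` output, where the fingerprint is field 10 of an `fpr` record. The function names and messages are hypothetical.

```bash theme={null}
expected_fpr="31DDDE24DDFAB679F42D7BD2BAA929FF1A7ECACE"

# Hypothetical helper: print the fingerprint that follows each primary key ("pub")
# record, skipping the fingerprints of subkeys.
primary_fingerprints() {
  awk -F: '$1 == "pub" { want = 1; next } want && $1 == "fpr" { print $10; want = 0 }'
}

# Hypothetical helper: succeed only when the file holds exactly the expected primary key.
verify_key() {
  found=$(gpg --show-keys --with-colons "$1" | primary_fingerprints)
  if [ "$found" = "$expected_fpr" ]; then
    echo "fingerprint matches"
  else
    echo "unexpected fingerprint: ${found:-none}" >&2
    return 1
  fi
}
```

Run `verify_key /usr/share/keyrings/claude-desktop-archive-keyring.asc`. A file with an extra primary key produces two fingerprints, so the comparison fails in that case too.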

Register the repository:

```bash theme={null}
echo "deb [arch=amd64,arm64 signed-by=/usr/share/keyrings/claude-desktop-archive-keyring.asc] https://downloads.claude.ai/claude-desktop/apt/stable stable main" | sudo tee /etc/apt/sources.list.d/claude-desktop.list
```

**2. Install the package**

Refresh your package lists:

```bash theme={null}
sudo apt update
```

If `apt update` can't reach or verify a repository that you added for another app, you can still continue. If the error names `downloads.claude.ai`, start again from the first step.
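
To separate those two cases in long output, a small filter can help. This is a sketch: `check_update_log` is a hypothetical name, and it assumes English output in which problem lines start with `Err:`, `E:`, `W:`, `Error:`, or `Warning:`.

```bash theme={null}
# Hypothetical helper: read apt output on stdin, print problem lines that name
# Anthropic's host, and fail if there are any.
check_update_log() {
  # Assumption: apt marks problem lines with one of these prefixes.
  if grep -E '^(Err|E|W|Error|Warning):' | grep -F 'downloads.claude.ai'; then
    echo "start again from the first step"
    return 1
  fi
  echo "no errors name downloads.claude.ai"
}
```

Run it as `sudo env LC_ALL=C apt-get update 2>&1 | check_update_log`. Setting `LC_ALL=C` keeps the prefixes in English.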

Install the app:

```bash theme={null}
sudo apt install claude-desktop
```

**3. Launch and sign in**

Launch **Claude** from your application launcher, or run `claude-desktop` from a terminal, and sign in with your Anthropic account.

The Linux app signs in the same way as on macOS and Windows: with a claude.ai subscription, or through your organization's SSO. To use Desktop with a Claude API key, Amazon Bedrock, Google Cloud's Agent Platform, Microsoft Foundry, or an LLM gateway instead, see [Claude Desktop on 3P](https://claude.com/docs/third-party/claude-desktop/overview). For proxy servers and custom certificate authorities in those deployments, see [network configuration](/docs/en/network-config).

### Install from a downloaded file

If you can't install through [Anthropic's apt repository](#install), download the Claude Desktop `.deb` package directly from the repository.

The following command looks up the newest package for your architecture in the repository index, then downloads it to the current directory:

```bash theme={null}
curl -fLO "https://downloads.claude.ai/claude-desktop/apt/stable/$(curl -s "https://downloads.claude.ai/claude-desktop/apt/stable/dists/stable/main/binary-$(dpkg --print-architecture)/Packages" | grep '^Filename: pool/main/c/claude-desktop/claude-desktop_' | sort -V | tail -n 1 | cut -d' ' -f2)"
```

If the command fails with `Remote file name has no length`, the lookup returned no package path. This can mean the repository index couldn't be fetched, for example when your network blocks `downloads.claude.ai`, or that no package exists for your architecture. Confirm that your network can reach `downloads.claude.ai` and that `dpkg --print-architecture` prints `amd64` or `arm64`; the repository doesn't publish packages for other architectures.
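
To find out which part failed, you can split the one-line command into steps. This sketch uses the same URLs and filter as that command; the function names and error messages are hypothetical.

```bash theme={null}
repo="https://downloads.claude.ai/claude-desktop/apt/stable"

# Hypothetical helper: read a Packages index on stdin and print the path
# that sorts highest by version.
newest_package_path() {
  grep '^Filename: pool/main/c/claude-desktop/claude-desktop_' | sort -V | tail -n 1 | cut -d' ' -f2
}

# Hypothetical helper: check the architecture, fetch the index, then download.
download_claude_desktop() {
  arch=$(dpkg --print-architecture) || return 1
  case "$arch" in
    amd64|arm64) ;;
    *) echo "no packages for architecture: $arch" >&2; return 1 ;;
  esac
  # -f fails on HTTP errors; -sS hides progress but still prints errors.
  index=$(curl -fsS "$repo/dists/stable/main/binary-$arch/Packages") || {
    echo "could not fetch the repository index" >&2
    return 1
  }
  path=$(printf '%s\n' "$index" | newest_package_path)
  if [ -z "$path" ]; then
    echo "the index lists no claude-desktop package" >&2
    return 1
  fi
  curl -fLO "$repo/$path"
}
```

Run `download_claude_desktop` from the directory where you want the file. `sort -V` compares numbers by value, so a version such as `1.10` sorts after `1.9`.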

To install without registering Anthropic's apt repository, create `/etc/default/claude-desktop` with the line `CLAUDE_DESKTOP_ADD_REPO="false"` before you install the package. Without the repository, apt doesn't deliver new versions; to update, rerun the download command and reinstall, or [register the repository](#install) later.
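
One way to create that file is to stage it as your own user, check it, and then copy it into place. In this sketch, the temporary file and the `staged` variable are illustrative; only the setting and the target path come from the text above.

```bash theme={null}
# Illustrative temporary file for the setting.
staged=$(mktemp)

# Single quotes keep the double quotes around "false" in the file.
printf '%s\n' 'CLAUDE_DESKTOP_ADD_REPO="false"' > "$staged"

# Review the content before copying it into /etc.
cat "$staged"
```

Copy it into place with `sudo install -m 0644 "$staged" /etc/default/claude-desktop`. Mode `0644` is an assumption based on the usual permissions in `/etc/default`, and the command overwrites any existing file at that path.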

Then open the downloaded file with your software installer, such as GNOME Software, or install it with apt from the directory that contains it:

```bash theme={null}
sudo apt install ./claude-desktop_*.deb
```

If apt reports `E: Unsupported file ./claude-desktop_*.deb given on commandline`, the pattern didn't match a `.deb` file in the current directory. Confirm the download completed, then run the command again from the directory that contains the file.
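
The pattern can also match several files if you kept earlier downloads. This minimal sketch picks one file and reports an empty match clearly. The `newest_deb` name is hypothetical, and it assumes every matching file is for your architecture.

```bash theme={null}
# Hypothetical helper: print the claude-desktop .deb in directory $1 that sorts
# highest by version. Assumes all matches share one architecture.
newest_deb() {
  set -- "$1"/claude-desktop_*.deb
  # An unmatched pattern stays literal, so the first entry won't exist.
  if [ ! -e "$1" ]; then
    echo "no claude-desktop .deb found" >&2
    return 1
  fi
  printf '%s\n' "$@" | sort -V | tail -n 1
}
```

Use it as `deb=$(newest_deb .) && sudo apt install "$deb"`. The printed path keeps its `./` prefix, which tells apt to treat the argument as a file rather than a package name.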

The `.deb` installs Anthropic's signing key for you at `/usr/share/keyrings/claude-desktop-archive-keyring.asc`. Unless you turned registration off with `CLAUDE_DESKTOP_ADD_REPO`, the package also registers the apt repository, so future updates arrive with your system's [regular package updates](#update).

## Update

The desktop app doesn't update itself on Linux. Updates arrive with your system's regular package updates:

```bash theme={null}
sudo apt update && sudo apt upgrade
```

Your distribution's graphical software updater also picks up new versions.
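
To check whether an update is waiting, you can compare the installed and candidate versions that `apt-cache policy` reports. This is a sketch; `update_status` and its messages are hypothetical, and it assumes English output.

```bash theme={null}
# Hypothetical helper: read `apt-cache policy <package>` output on stdin and
# summarize it. Assumes the English "Installed:" and "Candidate:" labels.
update_status() {
  awk '
    $1 == "Installed:" { installed = $2 }
    $1 == "Candidate:" { candidate = $2 }
    END {
      if (candidate == "" || candidate == "(none)") print "no candidate version"
      else if (installed == "(none)") print "not installed"
      else if (installed == candidate) print "up to date: " installed
      else print "update available: " installed " -> " candidate
    }'
}
```

After `sudo apt update`, run `LC_ALL=C apt-cache policy claude-desktop | update_status`. To upgrade only this package, run `sudo apt-get install --only-upgrade claude-desktop`. Without the repository registered, apt has no newer candidate to compare against, so the sketch reports the installed version as up to date.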

## Uninstall

```bash theme={null}
sudo apt remove claude-desktop
```

Uninstalling the package also removes the repository entry and signing key it registered. If you added the repository entry yourself with the [Add Anthropic's apt repository](#install) step, remove it too:

```bash theme={null}
sudo rm /etc/apt/sources.list.d/claude-desktop.list
```
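
To confirm nothing you created by hand is left behind, you can list the system files this page mentions. This sketch only reports files and doesn't delete them. The `list_leftovers` name and its optional root argument are hypothetical, and the list doesn't cover per-user app data.

```bash theme={null}
# Hypothetical helper: print each known file that still exists.
# The optional $1 is a root prefix, useful for checking a mounted system.
list_leftovers() {
  root=${1:-}
  for path in \
    /etc/apt/sources.list.d/claude-desktop.list \
    /usr/share/keyrings/claude-desktop-archive-keyring.asc \
    /etc/default/claude-desktop
  do
    if [ -e "$root$path" ]; then
      echo "$path"
    fi
  done
}

list_leftovers
```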

## Troubleshoot

### Unable to locate package claude-desktop

If `sudo apt install claude-desktop` fails with `E: Unable to locate package claude-desktop`, apt didn't find the repository you added. Check the following:

* Run `sudo apt update` after adding the repository. `apt install` on its own doesn't see a repository you added after the last time you ran `apt update`.
* Confirm the repository entry was written. `sudo cat /etc/apt/sources.list.d/claude-desktop.list` should show the `deb` line from the [Add Anthropic's apt repository](#install) step. If the file is empty or missing, run that step again.
* Confirm your architecture is supported. `dpkg --print-architecture` should print `amd64` or `arm64`. The repository doesn't publish packages for other architectures.
* Run `sudo apt update` again and check its output for errors related to `downloads.claude.ai`. A network or key error there means the repository was added but couldn't be reached or verified.
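
The repository entry and architecture checks can be scripted. This is a minimal sketch with hypothetical function names and messages; it assumes the one-line `deb` format from the install step.

```bash theme={null}
# Hypothetical helper: check that file $1 holds the expected deb line.
check_repo_entry() {
  if [ ! -s "$1" ]; then
    echo "entry missing or empty"
  elif [ ! -r "$1" ]; then
    echo "entry not readable by this user"
  elif grep -q '^deb .*https://downloads\.claude\.ai/claude-desktop/apt/stable stable main' "$1"; then
    echo "entry found"
  else
    echo "entry has unexpected content"
  fi
}

# Hypothetical helper: check that the repository publishes packages for $1.
check_arch() {
  case "$1" in
    amd64|arm64) echo "architecture supported" ;;
    *) echo "architecture not supported: $1" ;;
  esac
}

check_repo_entry /etc/apt/sources.list.d/claude-desktop.list
check_arch "$(dpkg --print-architecture 2>/dev/null || echo unknown)"
```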

If the repository is in place and reachable and the package is still not found, [install from a downloaded file](#install-from-a-downloaded-file) instead.

### Unmet dependencies

If `apt` stops with `The following packages have unmet dependencies` or `Unsatisfied dependencies`, read which dependency it names:

* `libc6 (>= 2.34)`: your distribution is older than the package supports. Ubuntu 20.04 ships `libc6` 2.31. Upgrade to Ubuntu 22.04 or later, or Debian 12 or later.
* All missing dependencies show `not installable` with an `:amd64` or `:arm64` suffix: you downloaded the `.deb` for a different architecture than your machine's. Run `dpkg --print-architecture` and download the matching `.deb`, or [install from the apt repository](#install), which selects the package for your architecture.
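
You can test a downloaded `.deb` for both causes before installing it. In this sketch, the function names and messages are hypothetical, and it assumes the version from `getconf GNU_LIBC_VERSION` matches your `libc6` package version.

```bash theme={null}
# Hypothetical helper: $1 is the package architecture, $2 the machine
# architecture, and $3 the glibc version.
diagnose_deps() {
  if [ "$1" != "$2" ]; then
    echo "architecture mismatch: package is $1, machine is $2"
  elif [ "$(printf '2.34\n%s\n' "$3" | sort -V | head -n 1)" != "2.34" ]; then
    echo "libc6 too old: $3"
  else
    echo "architecture and libc6 look compatible"
  fi
}

# Hypothetical helper: gather the three values for the .deb file at $1.
check_deb() {
  deb_arch=$(dpkg-deb --field "$1" Architecture) || return 1
  # getconf prints "glibc <version>"; keep the second field.
  libc=$(getconf GNU_LIBC_VERSION | cut -d' ' -f2)
  diagnose_deps "$deb_arch" "$(dpkg --print-architecture)" "$libc"
}
```

Run `check_deb` with the path of the `.deb` file you downloaded.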

### Running as root without `--no-sandbox` is not supported

If `claude-desktop` exits with this message, you launched it as root. Log in as a regular user and launch it from there.
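
If you start the app from a script, a small guard can catch this case early. This is a sketch; the `launch_claude_desktop` name and its message are hypothetical.

```bash theme={null}
# Hypothetical wrapper: refuse to launch when the effective user ID is 0 (root).
launch_claude_desktop() {
  if [ "$(id -u)" -eq 0 ]; then
    echo "run claude-desktop as a regular user, not root" >&2
    return 1
  fi
  claude-desktop
}
```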

### Your sign-in won't be saved on this device

Claude Desktop saves your sign-in in your desktop's keyring, such as GNOME Keyring or KDE Wallet. If it can't reach an unlocked keyring, it doesn't save your sign-in, and you have to sign in again each time you launch the app. Check for these keyring problems:

* **No keyring installed, on a desktop other than KDE Plasma**: if you installed with `--no-install-recommends`, or your system is a minimal image that skips recommended packages, apt didn't install a keyring. Install GNOME Keyring with `sudo apt install gnome-keyring`.
* **KDE Plasma with GNOME Keyring also installed**: KDE Wallet comes with the Plasma desktop. The two keyrings conflict, and Claude Desktop can show this notice even though KDE Wallet works. Remove the extra one with `sudo apt remove gnome-keyring`, then restart your computer.
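* **Keyring installed but locked**: unlock it in your desktop's keyring manager, such as Passwords and Keys (Seahorse) for GNOME Keyring or KDE Wallet Manager for KDE Wallet.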
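
To work out which case applies, you can look at your desktop and whether `gnome-keyring` is installed. This is a rough sketch: `keyring_hint` is a hypothetical name, it assumes Plasma sets `XDG_CURRENT_DESKTOP` to a value containing `KDE`, and it ignores other keyring providers.

```bash theme={null}
# Hypothetical helper: $1 is the desktop name, $2 is "yes" or "no" for
# whether gnome-keyring is installed.
keyring_hint() {
  case "$1:$2" in
    *KDE*:yes) echo "possible conflict: remove gnome-keyring and restart" ;;
    *KDE*:no) echo "check that KDE Wallet is unlocked" ;;
    *:no) echo "install gnome-keyring" ;;
    *) echo "check that GNOME Keyring is unlocked" ;;
  esac
}

installed=no
if dpkg-query -W -f='${Status}' gnome-keyring 2>/dev/null | grep -q 'ok installed'; then
  installed=yes
fi

# Assumption: XDG_CURRENT_DESKTOP contains "KDE" in a Plasma session.
keyring_hint "${XDG_CURRENT_DESKTOP:-}" "$installed"
```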

After the fix, restart the app and sign in. Then quit and launch it again to confirm the app opens with you still signed in.

### Cowork isn't available

If Cowork shows one of these messages, fix the requirement it names, then restart the app:

* **Cowork requires QEMU**: install the [QEMU and UEFI firmware packages](#cowork-requirements) the message lists.
* **Cowork requires hardware virtualization (KVM)**: turn on [hardware virtualization](#cowork-requirements) in your firmware settings.
* **Claude doesn't have permission to use virtualization (/dev/kvm)**: add your user to the [`kvm` group](#cowork-requirements), then log out and back in.
* **Cowork requires the `vhost_vsock` kernel module**: run `sudo modprobe vhost_vsock`, then restart the app. That loads the module for the current boot only. To load it on every boot, run `echo vhost_vsock | sudo tee /etc/modules-load.d/vhost_vsock.conf`.
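
To confirm both parts of the `vhost_vsock` fix, you can check whether the module is loaded now and whether it's configured to load at boot. This minimal sketch uses a hypothetical function name and assumes `vhost_vsock` is a loadable module rather than built into the kernel.

```bash theme={null}
# Hypothetical helper: $1 is the loaded-modules list, $2 the boot config directory.
# Assumption: a built-in vhost_vsock would not appear in /proc/modules.
vsock_module_status() {
  if grep -qs '^vhost_vsock ' "$1"; then
    echo "loaded now: yes"
  else
    echo "loaded now: no"
  fi
  # -x matches only lines that consist of the module name alone.
  if grep -qsx 'vhost_vsock' "$2"/*.conf; then
    echo "loads at boot: yes"
  else
    echo "loads at boot: no"
  fi
}

vsock_module_status /proc/modules /etc/modules-load.d
```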

## What's not in the Linux beta yet

* **Computer Use**: [app and screen control](/docs/en/desktop#let-claude-use-your-computer) isn't available on Linux.
* **Quick Entry global hotkey**: works on X11. On native Wayland it requires your desktop environment's GlobalShortcuts portal.
* **Fedora and RHEL**: only Debian-based distributions are supported today.
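
To see which Quick Entry case applies to you, check your session type. This sketch uses a hypothetical `hotkey_hint` function and assumes your login session sets `XDG_SESSION_TYPE`; it doesn't test whether the portal itself is available.

```bash theme={null}
# Hypothetical helper: map a session type to the Quick Entry hotkey status.
hotkey_hint() {
  case "$1" in
    x11) echo "X11: the hotkey should work" ;;
    wayland) echo "Wayland: the hotkey needs the GlobalShortcuts portal" ;;
    *) echo "session type unknown" ;;
  esac
}

# Assumption: the session sets XDG_SESSION_TYPE to x11 or wayland.
hotkey_hint "${XDG_SESSION_TYPE:-}"
```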

For anything not yet available in the desktop app, the [CLI](/docs/en/quickstart) runs the same Claude Code engine and supports a wider range of Linux distributions; see the [system requirements](/docs/en/setup#system-requirements).