# Get started with the desktop app
Source: https://code.claude.com/docs/en/desktop-quickstart

Install the Claude desktop app, open the Code tab, and start your first Claude Code session on a project folder on your computer.

The desktop app gives you Claude Code with a graphical interface. You can ask Claude to work on the code in a folder on your computer, then review the changes yourself, without using a terminal.

Claude Code is in the **Code** tab at the top of the app's sidebar. This page walks through installing the app and starting your first session there. You need a [Pro, Max, Ultra, Team, or Enterprise subscription](https://claude.com/pricing?utm_source=claude_code\&utm_medium=docs\&utm_content=desktop_quickstart_pricing) to follow along.

> [Download for macOS](https://claude.ai/claude-code/desktop-download?platform=mac\&utm_source=claude_code\&utm_medium=docs)
>
> Universal build for Intel and Apple Silicon

> [Download for Windows](https://claude.ai/claude-code/desktop-download?platform=win\&utm_source=claude_code\&utm_medium=docs)
>
> For x64 processors, and ARM64 on Windows 11

> [Get Claude for Linux (beta)](/docs/en/desktop-linux)
>
> apt or .deb for Ubuntu and Debian

To install on Windows 10 with an ARM64 processor, download the [ARM64 installer](https://claude.ai/claude-code/desktop-download?platform=win-arm64\&utm_source=claude_code\&utm_medium=docs). On Linux, install with apt; see [Claude Desktop on Linux](/docs/en/desktop-linux).
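If you're unsure which download applies, or you're scripting setup for several machines, the rules above fit in a few lines. This is a minimal sketch: `pick_download` and its return labels are hypothetical, and it assumes Windows 11 starts at OS build 22000.

```python
import platform
import sys

# Assumption: OS builds at or above this number are Windows 11.
WINDOWS_11_FIRST_BUILD = 22000


def pick_download(system: str, machine: str, windows_build: int = 0) -> str:
    """Hypothetical helper: map an OS and CPU to one of the downloads."""
    if system == "Darwin":
        # One universal build covers Intel and Apple Silicon.
        return "macOS universal build"
    if system == "Windows":
        is_arm = machine.upper() == "ARM64"
        # Only ARM64 on Windows 10 needs the separate installer.
        if is_arm and windows_build < WINDOWS_11_FIRST_BUILD:
            return "Windows ARM64 installer"
        return "Windows installer"
    if system == "Linux":
        return "Linux apt or .deb package"
    raise ValueError(f"No download listed for {system}")


if __name__ == "__main__":
    # getwindowsversion() only exists on Windows.
    build = sys.getwindowsversion().build if sys.platform == "win32" else 0
    print(pick_download(platform.system(), platform.machine(), build))
```

An x64 build of Python running under emulation on an ARM64 PC may report the wrong processor, so check your system settings if the result looks off.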

> [!NOTE]
>
> These cases are covered on other pages:
>
> * **Already set up**: see [Use Claude Code Desktop](/docs/en/desktop) for everything the Code tab can do
> * **Want `claude` in your terminal**: [install the CLI](/docs/en/quickstart) separately
> * **Using an Anthropic Console API key or a third-party provider**: see [the exception for the desktop app](/docs/en/feature-availability#features-that-require-a-claude-subscription) in the list of features that require a Claude subscription
> * **Using chat or Cowork**: see the [Claude Help Center](https://support.claude.com/)
> * **Need more on installing or deploying the desktop app**: see the [Claude Desktop support articles](https://support.claude.com/en/collections/16163169-claude-desktop)

## Install

**1. Install and sign in**

On macOS and Windows, download the installer from the links above and run it. On Linux, follow the install steps in [Claude Desktop on Linux](/docs/en/desktop-linux). Launch Claude from your Applications folder on macOS, the Start menu on Windows, or your application launcher on Linux, then sign in with your Anthropic account.

**2. Open the Code tab**

Click the **Code** tab at the top of the sidebar. If the tabs show only icons, hover over one to see its name. If a prompt or an error appears after you click **Code**, follow the matching fix:

* **Prompt to upgrade**: you need to [subscribe to a paid plan](https://claude.com/pricing?utm_source=claude_code\&utm_medium=docs\&utm_content=desktop_quickstart_upgrade) first
* **Prompt to sign in online**: complete the sign-in and restart the app
* **403 error**: see [authentication troubleshooting](/docs/en/desktop#403-or-authentication-errors-in-the-code-tab)

The desktop app includes Claude Code, so you don't need to install Node.js or the CLI to use the Code tab.

## Start your first session

With the Code tab open, choose a project and give Claude something to do. If the prompt box is in the middle of the window, see [where to choose a folder](/docs/en/desktop#start-a-session-from-a-centered-prompt-box).

**1. Choose an environment and folder**

In the [row under the prompt box](/docs/en/desktop#start-a-session), click the first control, the environment selector, and select the top entry in the **Local** group. Then click the project folder control beside the environment selector, select **Open folder…**, and choose your project's directory.

If a new session shows the environment above your prompt box instead of under it, you have the earlier layout. See [Check which layout you have](/docs/en/desktop#check-which-layout-you-have).

> [!TIP]
>
> Start with a small project you know well. It's the fastest way to see what Claude Code can do.

Instead of **Local**, you can choose one of these environments:

* **Cloud**: Run sessions in the cloud that continue even if you close the app. See [Use Claude Code in the cloud](/docs/en/claude-code-on-the-web) for how cloud sessions work.
* **SSH**: Connect to a remote machine over SSH, such as your own server, a cloud VM, or a dev container. [Add a connection](/docs/en/desktop-ssh) first. Desktop installs Claude Code on the remote machine automatically the first time you connect. A running task can [keep going while Desktop is disconnected](/docs/en/desktop-ssh#leave-a-task-running), but if it uses a Claude account, it can stop when that sign-in expires.
* **WSL** (Windows): Run the session inside a [WSL 2 distribution](/docs/en/desktop-wsl); Claude Code, tools, and git execute on the Linux side with native paths.
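Before adding an SSH connection, it can help to confirm the host is reachable from your machine at all. The sketch below is an optional check, not something Desktop requires. It assumes an OpenSSH client on your `PATH` and a login that needs no typed password; the function names and the `user@devbox` host are hypothetical.

```python
import subprocess
import sys


def ssh_check_command(host: str) -> list[str]:
    """Hypothetical helper: build an ssh call that logs in and exits."""
    return [
        "ssh",
        "-o", "BatchMode=yes",     # fail instead of prompting for a password
        "-o", "ConnectTimeout=5",  # give up connecting after 5 seconds
        host,
        "true",                    # remote command that does nothing and succeeds
    ]


def can_connect(host: str) -> bool:
    """Return True if the login and the remote command both succeed."""
    result = subprocess.run(ssh_check_command(host), capture_output=True)
    return result.returncode == 0


if __name__ == "__main__" and len(sys.argv) > 1:
    # Hypothetical usage: python check_ssh.py user@devbox
    print("reachable" if can_connect(sys.argv[1]) else "not reachable")
```

For WSL, running `wsl --list --verbose` on Windows lists your distributions and their WSL version.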

**2. Choose a model**

Select a model from the model picker toward the right end of the row under the prompt box. See [models](/docs/en/model-config#available-models) for a comparison of the available models. You can change the model later from the model picker.

**3. Tell Claude what to do**

Type what you want Claude to do:

* `Find a TODO comment and fix it`
* `Add tests for the main function`
* `Create a CLAUDE.md with instructions for this codebase`

Sending your first prompt starts a [session](/docs/en/desktop#work-in-parallel-with-sessions): a conversation with Claude about your code.
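To try the sample prompts without touching a real project, you can generate a throwaway folder that has a TODO comment and a `main` function. This is a minimal sketch; the script, the `main.py` contents, and the `claude-practice` folder name are all hypothetical.

```python
import sys
from pathlib import Path

# Hypothetical starter file: one TODO to fix and a main() to test.
MAIN_PY = '''\
def average(values):
    # TODO: handle an empty list
    return sum(values) / len(values)


def main():
    print(average([1, 2, 3]))


if __name__ == "__main__":
    main()
'''


def create_practice_project(root: Path) -> Path:
    """Create the folder and return the path to its main.py."""
    # mkdir raises FileExistsError if root exists, so nothing is overwritten.
    root.mkdir(parents=True)
    target = root / "main.py"
    target.write_text(MAIN_PY, encoding="utf-8")
    return target


if __name__ == "__main__" and len(sys.argv) > 1:
    # Hypothetical usage: python make_practice.py claude-practice
    print(create_practice_project(Path(sys.argv[1])))
```

Open the new folder with **Open folder…**. Running `git init` and committing `main.py` first gives you a clean baseline to compare Claude's edits against.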

**4. Review and accept changes**

Check your [permission mode](/docs/en/desktop#choose-a-permission-mode) in the row under the prompt box to see whether Claude waits for your approval:

* **Auto or Accept edits**: Claude applies its file changes, and an indicator such as `+12 -1` appears so you can review them in the [diff view](/docs/en/desktop#review-changes-with-diff-view)
* **Manual**: Claude proposes each change and waits for your approval before applying it

In Manual mode, you'll see:

1. A diff showing exactly what will change
2. Buttons to approve or decline each change
3. Real-time updates as Claude works through your request

## Now what?

You've made your first edit. For the full reference on everything Desktop can do, see [Use Claude Code Desktop](/docs/en/desktop). Here are some things to try next.

**Interrupt and steer.** You can redirect Claude at any point. Click the stop button to interrupt immediately, or type a correction and press **Enter** to send it without stopping the running action.

**Give Claude more context.** Type `@filename` in the prompt box to pull a specific file into the conversation. Pointing Claude at the files relevant to your task helps it produce better results. See [Add files and context](/docs/en/desktop#add-files-and-context-to-prompts).

**Use skills for repeatable tasks.** Type `/` or click **+** → **Slash commands** to browse [built-in commands](/docs/en/commands), [custom skills](/docs/en/skills), and plugin skills. Skills are reusable prompts you can invoke whenever you need them, like code review checklists or deployment steps.
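As a rough example, a code review checklist could be saved as a project skill. This sketch assumes project skills live at `.claude/skills/<name>/SKILL.md` with `name` and `description` frontmatter; check [custom skills](/docs/en/skills) for the current format. The `review-checklist` name and its contents are hypothetical.

```python
import sys
from pathlib import Path

SKILL_NAME = "review-checklist"  # hypothetical skill name

# Assumed layout: YAML frontmatter, then the reusable prompt in Markdown.
SKILL_MD = f"""\
---
name: {SKILL_NAME}
description: Review the current changes against the team checklist
---

Review the uncommitted changes and report on each item:

1. New code paths have tests.
2. Errors are handled rather than silently ignored.
3. No secrets or debug output are left in the diff.
"""


def write_skill(project: Path) -> Path:
    """Write the skill file into the project and return its path."""
    skill_dir = project / ".claude" / "skills" / SKILL_NAME
    skill_dir.mkdir(parents=True, exist_ok=True)
    path = skill_dir / "SKILL.md"
    # Mode "x" refuses to replace an existing skill.
    with path.open("x", encoding="utf-8") as f:
        f.write(SKILL_MD)
    return path


if __name__ == "__main__" and len(sys.argv) > 1:
    # Hypothetical usage: python add_skill.py path/to/project
    print(write_skill(Path(sys.argv[1])))
```

Under those assumptions, typing `/` in the prompt box should list the new skill.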

**Review changes before committing.** After Claude edits files, a `+12 -1` indicator appears. Click it to open the [diff view](/docs/en/desktop#review-changes-with-diff-view), review modifications file by file, and comment on specific lines. Claude reads your comments and revises. To have Claude review the changes itself, enter [`/code-review`](/docs/en/desktop#review-your-code) in the prompt box.
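Assuming the indicator counts lines added and lines removed, you can get a comparable figure from git. This is a sketch rather than how Desktop computes it, and `summarize_numstat` is a hypothetical helper.

```python
import subprocess
import sys


def summarize_numstat(output: str) -> str:
    """Total the output of `git diff --numstat` as '+added -removed'."""
    added = removed = 0
    for line in output.splitlines():
        # Each line is: added<TAB>removed<TAB>path
        plus, minus, _path = line.split("\t", 2)
        if plus == "-":
            # git prints "-" for binary files, which have no line counts.
            continue
        added += int(plus)
        removed += int(minus)
    return f"+{added} -{removed}"


if __name__ == "__main__" and len(sys.argv) > 1:
    # Hypothetical usage: python diffstat.py path/to/project
    result = subprocess.run(
        ["git", "-C", sys.argv[1], "diff", "--numstat", "HEAD"],
        capture_output=True, text=True, check=True,
    )
    print(summarize_numstat(result.stdout))
```

`git diff HEAD` skips untracked files, so the total can differ from the indicator when Claude creates new files.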

**Adjust how much control you have.** Your [permission mode](/docs/en/desktop#choose-a-permission-mode) sets how much Claude can do without asking for approval:

* **Auto**: a classifier reviews actions in the background and blocks the risky ones instead of asking you.
* **Manual**: Claude asks before editing files or running commands.
* **Accept edits**: Claude auto-accepts file edits for faster iteration.
* **Plan**: Claude proposes an approach before starting the work, which is useful before a large refactor.
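The four modes can be pictured as a small decision function. This is a simplified mental model, not the app's logic: `outcome` and its labels are hypothetical, `risky` stands in for the classifier's verdict, and `command` means a terminal command that is neither read-only nor a common filesystem command like `mkdir`, which **Accept edits** still asks about outside a cloud session.

```python
def outcome(mode: str, action: str, risky: bool = False) -> str:
    """Hypothetical model of what happens when Claude attempts an action."""
    if action not in ("edit", "command"):
        raise ValueError(f"Unknown action: {action}")
    if mode == "Auto":
        # `risky` stands in for the background classifier's verdict.
        return "blocked" if risky else "runs"
    if mode == "Manual":
        return "asks you"
    if mode == "Accept edits":
        # File edits and common filesystem commands like mkdir are auto-accepted;
        # "command" here covers the other commands that aren't read-only.
        return "runs" if action == "edit" else "asks you"
    if mode == "Plan":
        # Shell commands can run during planning; how they're checked depends on the session.
        return "proposes a plan first" if action == "edit" else "depends on the session"
    raise ValueError(f"Unknown mode: {mode}")


if __name__ == "__main__":
    # Print one row per mode for non-risky actions.
    for mode in ("Auto", "Manual", "Accept edits", "Plan"):
        print(f"{mode}: edit {outcome(mode, 'edit')}, command {outcome(mode, 'command')}")
```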

**Add plugins for more capabilities.** Install [plugins](/docs/en/desktop#install-plugins) that add skills, agents, MCP servers, and more.

**Arrange your workspace.** Drag the chat, diff, terminal, file, and browser panes into whatever layout you want. Open the terminal with **Ctrl+\`** to run commands alongside your session, or click a file path to open it. See [Arrange your workspace](/docs/en/desktop#arrange-your-workspace).

**Preview your app.** When you run your dev server in the desktop app, your app opens in the Browser pane, which can also [open external sites](/docs/en/desktop#browse-external-sites). Claude can view the running app, test endpoints, inspect logs, and iterate on what it sees. See [Preview your app](/docs/en/desktop#preview-your-app).
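If your project has no dev server yet, a tiny one is enough to experiment with: a page to view, an endpoint to test, and request logs to inspect. This is a minimal sketch using only the standard library; the `/health` route, port 8000, and the `--serve` flag are hypothetical choices.

```python
import json
import sys
from http.server import BaseHTTPRequestHandler, HTTPServer


def route(path: str) -> tuple[int, str, str]:
    """Return (status, content type, body) for a request path."""
    if path == "/":
        return 200, "text/html; charset=utf-8", "<h1>Hello from the dev server</h1>"
    if path == "/health":  # hypothetical endpoint to test
        return 200, "application/json", json.dumps({"ok": True})
    return 404, "text/plain; charset=utf-8", "Not found"


class Handler(BaseHTTPRequestHandler):
    def do_GET(self) -> None:
        status, content_type, body = route(self.path)
        data = body.encode("utf-8")
        # send_response also logs the request line to stderr.
        self.send_response(status)
        self.send_header("Content-Type", content_type)
        self.send_header("Content-Length", str(len(data)))
        self.end_headers()
        self.wfile.write(data)


if __name__ == "__main__" and "--serve" in sys.argv:
    # Bind to localhost only; 8000 is an arbitrary port.
    HTTPServer(("127.0.0.1", 8000), Handler).serve_forever()
```

Saved as `server.py`, it starts with `python server.py --serve`. You could then ask Claude to check that `/health` responds.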

**Track your pull request.** After you open a PR, Claude Code monitors its CI check results and can automatically fix failures. See [Monitor pull request status](/docs/en/desktop#monitor-pull-request-status).
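To look at the same CI results yourself, one option is the GitHub CLI. This sketch assumes the PR is on GitHub and that your `gh` version supports `gh pr checks --json name,bucket`; `group_checks` is a hypothetical helper.

```python
import json
import subprocess
import sys


def group_checks(payload: str) -> dict[str, list[str]]:
    """Group check names by their bucket, such as pass, fail, or pending."""
    groups: dict[str, list[str]] = {}
    # Assumed shape: [{"name": "...", "bucket": "..."}, ...]
    for check in json.loads(payload):
        groups.setdefault(check["bucket"], []).append(check["name"])
    return groups


if __name__ == "__main__" and len(sys.argv) > 1:
    # Hypothetical usage, inside the repository: python checks.py <pr-number>
    # No check=True: gh may exit non-zero when checks fail or are pending.
    result = subprocess.run(
        ["gh", "pr", "checks", sys.argv[1], "--json", "name,bucket"],
        capture_output=True, text=True,
    )
    if not result.stdout.strip():
        sys.exit(result.stderr)
    for bucket, names in group_checks(result.stdout).items():
        print(f"{bucket}: {', '.join(names)}")
```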

**Put Claude on a schedule.** Set up [scheduled tasks](/docs/en/desktop-scheduled-tasks) to run Claude automatically on a recurring basis: a code review every morning, a weekly dependency audit, or a briefing that pulls from your connected tools.

**Scale up when you're ready.**

* Open [parallel sessions](/docs/en/desktop#work-in-parallel-with-sessions) from the sidebar to work on multiple tasks at once, optionally each in its own Git worktree.
* Open the [tasks pane](/docs/en/desktop#watch-background-tasks) to watch the subagents and background commands a session has running.
* Open a [side chat](/docs/en/desktop#ask-a-side-question-without-derailing-the-session) to ask a question without derailing the main thread.
* Send [long-running work to the cloud](/docs/en/desktop#run-long-running-tasks-in-the-cloud) so it continues even if you close the app, or [move a session you already started to the cloud](/docs/en/desktop#continue-in-another-surface) if a task takes longer than expected.
* [Connect external tools](/docs/en/desktop#extend-claude-code) like GitHub, Slack, and Linear to bring your workflow together.
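A Git worktree is a second checkout of the same repository in its own folder, so parallel tasks don't edit the same files. The sketch below shows the idea with plain git; the sibling-folder naming, the one-branch-per-task scheme, and the helper names are assumptions, not how Desktop lays out its worktrees.

```python
import subprocess
import sys
from pathlib import Path


def worktree_command(repo: Path, task: str) -> list[str]:
    """Hypothetical helper: build the git call for one task's checkout."""
    repo = repo.resolve()
    # Assumed naming: a sibling folder such as myapp-fix-login.
    target = repo.parent / f"{repo.name}-{task}"
    # -b creates a new branch from HEAD and checks it out in the new folder.
    return ["git", "-C", str(repo), "worktree", "add", "-b", task, str(target)]


if __name__ == "__main__" and len(sys.argv) > 2:
    # Hypothetical usage: python worktrees.py path/to/repo fix-login add-tests
    for task_name in sys.argv[2:]:
        subprocess.run(worktree_command(Path(sys.argv[1]), task_name), check=True)
```

All worktrees share one commit history, so each task's branch can be merged as usual. `git worktree list` shows them, and `git worktree remove` deletes one when you're done.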

## What's next

* [Use Claude Code Desktop](/docs/en/desktop): permission modes, parallel sessions, diff view, connectors, and enterprise configuration
* [Coming from the CLI?](/docs/en/desktop#coming-from-the-cli): run Desktop and the CLI on the same project, and compare features, flag equivalents, and what's not available in Desktop
* [Troubleshooting](/docs/en/desktop#troubleshooting): solutions to common errors and setup issues
* [Best practices](/docs/en/best-practices): tips for writing effective prompts and getting the most out of Claude Code
* [Common workflows](/docs/en/common-workflows): tutorials for debugging, refactoring, testing, and more