# Schedule recurring tasks in Claude Code Desktop
Source: https://code.claude.com/docs/en/desktop-scheduled-tasks

Set up scheduled tasks in Claude Code Desktop to run Claude automatically on a recurring basis.

A scheduled task starts a new session at a time and frequency you choose. Use scheduled tasks for recurring work like daily code reviews, dependency audits and update checks, or morning briefings that pull from your calendar and inbox.

The Desktop app's **Scheduled tasks** page lists both local scheduled tasks and [cloud scheduled tasks](/docs/en/routines), which were formerly called routines:

* **Local task**: runs on your machine with direct access to your files and tools, but only fires while the app is open and your computer is awake
* **Cloud task**: runs even when your computer is off, and can also start on API calls or GitHub events

This page covers local scheduled tasks; for cloud scheduled tasks and their trigger options, see [Automate work with scheduled tasks](/docs/en/routines).

> [!NOTE]
>
> If your app shows the feature under its [earlier name](/docs/en/routines#where-the-name-routines-still-appears), click **Routines** wherever this page says **Scheduled** and **New routine** where it says **New task**.

## Compare scheduling options

Claude Code offers three ways to schedule recurring or one-off work:

| Property | [Cloud](/docs/en/routines) | [Desktop](/docs/en/desktop-scheduled-tasks) | [`/loop`](/docs/en/scheduled-tasks) |
| :- | :- | :- | :- |
| Runs on | Cloud, Anthropic-managed by default | Your machine | Your machine |
| Requires machine on | No | Yes | Yes |
| Requires open session | No | No | Yes |
| Persistent across restarts | Yes | Yes | Restored on `--resume`, with [exceptions](/docs/en/scheduled-tasks#limitations) |
| Access to local files | No (fresh clone) | Yes | Yes |
| MCP servers | Connectors configured per task | [Config files](/docs/en/mcp) and connectors | Inherits from session |
| Permission prompts | [Auto mode](/docs/en/routines#permission-prompts-during-a-run) by default | Configurable per task | Inherits from session |
| Customizable schedule | Yes | Yes | Yes |
| Minimum interval | 1 hour | 1 minute when Claude sets it, [1 hour in the forms](/docs/en/desktop-scheduled-tasks#schedule-options) | 1 minute |

> [!TIP]
>
> Use **cloud tasks** for work that should run reliably without your machine. Use **Desktop tasks** when you need access to local files and tools. Use **`/loop`** for quick polling during a session.
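
The comparison table can be read as a short decision rule. The following is a minimal sketch of that rule. The `Needs` class, its fields, and `pick_option` are hypothetical names, and preferring cloud when both cloud and Desktop would work is an assumption.

```python
from dataclasses import dataclass


@dataclass(frozen=True)
class Needs:
    """Hypothetical description of what a piece of scheduled work requires."""

    local_files: bool  # needs files or tools on your machine
    machine_may_be_off: bool  # must run while your computer is off
    session_only: bool  # only matters while a session is open
    interval_minutes: int  # time between runs


def pick_option(needs: Needs) -> str:
    """Hypothetical helper that maps requirements to a scheduling option."""
    # Cloud tasks use a fresh clone and have a 1-hour minimum interval.
    cloud_ok = not needs.local_files and needs.interval_minutes >= 60
    if needs.machine_may_be_off:
        if not cloud_ok:
            raise ValueError("only cloud runs with the machine off, and it can't meet these needs")
        return "cloud"
    if needs.session_only:
        return "/loop"
    # Assumption: prefer cloud when either cloud or Desktop would work.
    return "cloud" if cloud_ok else "desktop"


daily_local_review = Needs(True, False, False, 24 * 60)
print(pick_option(daily_local_review))  # desktop
```

The error case marks the one gap in the table: no option combines local file access or sub-hour intervals with a computer that is off.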

> [!NOTE]
>
> By default, local scheduled tasks run against whatever state your working directory is in, including uncommitted changes. To give each run its own [isolated Git worktree](/docs/en/desktop#run-a-session-in-its-own-worktree) instead, select **Worktree** in the task's [**Edit** form](#manage-scheduled-tasks) after you create it. The checkbox is available when the task's folder is a Git repository.
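
To see which uncommitted changes a run would pick up without **Worktree**, you can ask Git directly. This is a minimal sketch, assuming `git` is on your `PATH`. Both function names are hypothetical and aren't part of Desktop.

```python
import subprocess
from pathlib import Path
from typing import List, Optional


def parse_porcelain(output: str) -> List[str]:
    """Hypothetical helper: extract paths from `git status --porcelain` output."""
    # Each line is two status characters, a space, then the path.
    # A rename keeps its "old -> new" form.
    return [line[3:] for line in output.splitlines() if line]


def uncommitted_paths(folder: Path) -> Optional[List[str]]:
    """Hypothetical helper: list changed paths, or None if Git reports an error."""
    # Assumption: `git` is installed and on PATH.
    result = subprocess.run(
        ["git", "-C", str(folder), "status", "--porcelain"],
        capture_output=True,
        text=True,
    )
    if result.returncode != 0:
        return None  # usually means the folder isn't a Git repository
    return parse_porcelain(result.stdout)


# Sample output with one modified file and one untracked file.
sample = " M src/app.py\n?? notes.txt\n"
print(parse_porcelain(sample))  # ['src/app.py', 'notes.txt']
```

Call `uncommitted_paths` with the task's folder. An empty list means the working directory is clean, and `None` suggests the **Worktree** checkbox won't be available for that folder.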

## Create a scheduled task

Local scheduled tasks require Claude Desktop 1.1.5368 or later.

**1. Open the Scheduled tasks page**

In the [**Code** tab](/docs/en/desktop), click **Scheduled** in the sidebar or in the sidebar's **More** menu. If the sidebar shows **Routines** instead of **Scheduled**, click **Routines**, then click **New routine**, and continue with [Full-page form](#full-page-form).

**2. Start a new task**

Click **New task** or **New** to open the **New scheduled task** dialog. If a different screen opens, handle it before you continue:

* If a menu with **Set up manually** opens, select **Set up manually** to open the dialog.
* If a menu with **Local** and **Cloud** opens, or a full page opens in place of the dialog, go to [Full-page form](#full-page-form).

**3. Name the task**

Enter a name in the **Name** field. Desktop converts it to lowercase kebab-case and uses it as the task's folder name on disk, so the name must be unique across your tasks.

**4. Write the instructions**

In the box below the name, enter what Claude should do when the task runs.

**5. Turn on Only on this computer**

Skip the **Trigger** card for now and expand **Advanced settings** below it. On the **General** tab, turn on **Only on this computer** so the task runs on your machine in a local folder.

If the switch is unavailable, clear the repository, the GitHub event trigger, or the API trigger, because these make the task a [cloud scheduled task](/docs/en/routines).

**6. Pick the local folder**

In the **Local folder** row, select a folder. **Create** stays unavailable until you pick one.

**7. Set the schedule**

Back in the **Trigger** card, select a [schedule preset](#schedule-options).

**8. Choose the permission mode and model**

In the instructions box's toolbar, select a [permission mode](#permissions-for-scheduled-tasks) and model.

* **Permission mode**: if you leave it unchanged, runs use your Claude Code settings.
* **Model**: when **Only on this computer** is on and your account can use a model your organization set in [managed settings](/docs/en/managed-settings), the model menu button shows **Default** and that model's name. For example, if your organization set Sonnet 4.6, you see **Default · Sonnet 4.6**. If Desktop can't name the model, the button reads **Default · Set by admin** instead.

  If you then keep **Default**, Desktop starts runs with your organization's model. A [catch-up run](#missed-runs) that starts as the app opens can use the [runtime default for your account](/docs/en/model-config#default-model-setting) instead.

**9. Create the task**

Click **Create**. If you haven't trusted the folder yet, Desktop asks you to trust it at this point. The task's detail page opens.

If the model menu read **Default · Set by admin** and you want to know which model that is, click **Run now** on the detail page to run the task immediately. Then [open the run's session](#find-a-runs-session), where the row under the prompt box shows the model's name.

On the detail page, click the pencil icon to open the [**Edit** form](#manage-scheduled-tasks). There you can change the **Description** that Desktop filled in from your instructions, select **Worktree**, or switch the schedule to **Manual** or **Custom**.

You can also create a task by describing what you want in any [local Desktop session](/docs/en/desktop#environment-configuration). For example, "set up a daily code review that runs every morning at 9am" creates a recurring task. A request like "remind me at 3pm tomorrow to check the deploy" creates a one-time task that disables itself after it fires.
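
Because Desktop converts a task's name to lowercase kebab-case in step 3, two names that look different could map to the same folder. This minimal sketch shows how. Both function names are hypothetical.

```python
from typing import Set


def to_folder_name(name: str) -> str:
    """Hypothetical approximation of the lowercase kebab-case conversion."""
    # Kebab-case: lowercase words joined by hyphens.
    return "-".join(name.lower().split())


def name_is_free(name: str, existing_folders: Set[str]) -> bool:
    """Hypothetical check: True if the converted name isn't already a folder."""
    return to_folder_name(name) not in existing_folders


print(to_folder_name("Daily Code Review"))  # daily-code-review
print(name_is_free("daily code review", {"daily-code-review"}))  # False
```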

### Full-page form

If a menu with **Local** and **Cloud** opens, select **Local**. A page titled **New local routine** or **New local scheduled task** opens. Fill in its fields:

* **Name**: enter a name that is unique across your tasks.
* **Description**: enter a short description of the task.
* **Instructions**: enter what Claude should do when the task runs. In the same box, select the permission mode, the model, and the folder the task runs in.
* **Schedule**: select one of the [schedule options](#schedule-options).

Click **Create** to save the task and open its detail page. If **Create** is unavailable, hover over it to see what the form still needs.

## Schedule options

When you turn on **Only on this computer** under **Advanced settings**, the **Trigger** card offers Hourly, Daily, Weekdays, and Weekly.

To use a **Manual** or **Custom** schedule for such a task, open its [**Edit** form](#manage-scheduled-tasks) after you create it. That form and the [full-page form](#full-page-form) offer these six options:

* **Hourly**: runs every hour
* **Daily**: runs every day at the local time you pick
* **Weekdays**: same as Daily but skips Saturday and Sunday
* **Weekly**: runs once a week on the day and at the time you pick
* **Manual**: has no schedule and runs only when you click **Run now**. Useful for saving a prompt you trigger on demand.
* **Custom**: runs on a cron expression you enter, evaluated in your local time, such as `0 9 * * *` for 9:00 AM each day. Write days of the week and months as numbers, because the form doesn't accept names. Sunday is `0`, not `7`. The form rejects an expression that runs more often than once per hour.
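
The **Custom** rules can be sketched as a small checker for five-field cron expressions. This isn't the form's actual validator. It reads the common cron syntax for lists, ranges, and steps, and it checks "once per hour" by requiring that the minute field matches exactly one value. The names `expand` and `form_accepts` are hypothetical.

```python
from typing import Set

# (low, high) for minute, hour, day of month, month, and day of week.
# Day of week stops at 6 because Sunday is 0, not 7.
LIMITS = [(0, 59), (0, 23), (1, 31), (1, 12), (0, 6)]


def expand(field: str, low: int, high: int) -> Set[int]:
    """Hypothetical helper: return every value a cron field matches."""
    # Reads common cron lists (1,2), ranges (1-5), and steps (*/5).
    values: Set[int] = set()
    for part in field.split(","):
        span, _, step_text = part.partition("/")
        step = int(step_text) if step_text else 1
        if span == "*":
            start, end = low, high
        elif "-" in span:
            start, end = (int(n) for n in span.split("-", 1))
        else:
            start = int(span)  # names such as MON raise ValueError here
            end = high if step_text else start
        if step < 1 or not low <= start <= end <= high:
            raise ValueError(f"out of range: {part}")
        values.update(range(start, end + 1, step))
    return values


def form_accepts(expression: str) -> bool:
    """Hypothetical approximation of the Custom schedule rules."""
    fields = expression.split()
    if len(fields) != len(LIMITS):
        return False
    try:
        expanded = [expand(f, lo, hi) for f, (lo, hi) in zip(fields, LIMITS)]
    except ValueError:
        return False
    # Two or more minute values fire more than once within a matching hour.
    return len(expanded[0]) == 1


print(form_accepts("0 9 * * *"))  # True: 9:00 AM each day
print(form_accepts("0 9 * * MON"))  # False: names aren't accepted
print(form_accepts("0 9 * * 7"))  # False: Sunday is 0
print(form_accepts("*/30 * * * *"))  # False: runs twice per hour
```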

You can also ask Claude in a local Desktop session to set the schedule. Claude isn't held to the once-per-hour limit and can set a single run at a future time. For example, ask "run the test suite every 30 minutes" or "next Monday at 9am, summarize the pull requests merged since Friday."

## How scheduled tasks run

Local scheduled tasks run on your machine. Desktop checks the schedule every minute while the app is open and starts a fresh session when a task is due, independent of any manual sessions you have open. To stagger API traffic, each task starts a few minutes after its scheduled time. The delay is deterministic: the same task always starts at the same offset.

Tasks run only while the Desktop app is open and your computer is awake. If your computer sleeps through a scheduled time, that run is skipped, though Desktop may start a [catch-up run](#missed-runs) later. To prevent idle sleep, turn on **Keep computer awake** in **Settings > Desktop app** or **Settings > This computer > System**. Closing the laptop lid still puts the computer to sleep.

> [!NOTE]
>
> For tasks that need to run even when your computer is off, or that should trigger on an API call or GitHub event, create a [cloud scheduled task](/docs/en/routines) instead.

If a task's model [requires usage credits](/docs/en/model-config#fable-and-usage-credits) on your plan, Desktop can skip its runs, including **Run now**. To run the task again, open its [detail page](#manage-scheduled-tasks), then switch the model or choose to continue with usage credits.

### Find a run's session

To open the session a run started, go to the task's [detail page](#manage-scheduled-tasks) and click that run's row in the **History** list.

The sidebar's session list can also show a **Scheduled** group, with one row per task. To open the session of a task's latest run, click the task's row in that group. How you show the group depends on [which layout you have](/docs/en/desktop#check-which-layout-you-have):

* **Current layout**: open the [**Group and sort** menu](/docs/en/desktop#organize-and-find-sessions), select **Show**, then select **Scheduled**. The group starts collapsed, so click its heading to expand it.
* **Earlier layout**: the group appears in the session list without any setting to turn on.

In a run's session, you can see what Claude did, review changes, and respond to permission prompts.

## Missed runs

When the app starts or your computer wakes, Desktop checks whether each task missed any runs in the last seven days. If it did, Desktop starts exactly one catch-up run for the most recently missed time and discards anything older. A daily task that missed six days runs once on wake. Desktop shows a notification when a catch-up run starts.
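
The catch-up rule amounts to picking the latest missed time inside a seven-day window. A minimal sketch follows, where `catch_up_time` and the sample dates are hypothetical.

```python
from datetime import datetime, timedelta
from typing import Iterable, Optional

LOOKBACK = timedelta(days=7)


def catch_up_time(missed: Iterable[datetime], now: datetime) -> Optional[datetime]:
    """Hypothetical helper: the one missed time that gets a catch-up run, if any."""
    recent = [t for t in missed if now - LOOKBACK <= t <= now]
    # Keep only the most recent miss. Everything older is discarded.
    return max(recent, default=None)


# A daily 9am task that missed six days, with the computer waking at 11pm.
wake_time = datetime(2025, 6, 9, 23, 0)
missed_runs = [datetime(2025, 6, day, 9, 0) for day in range(4, 10)]
print(catch_up_time(missed_runs, wake_time))  # 2025-06-09 09:00:00
```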

Account for catch-up runs when you write prompts. A task scheduled for 9am might run at 11pm if your computer was asleep all day. If timing matters, add guardrails to the prompt itself, for example: "Only review today's commits. If it's after 5pm, skip the review and post a summary of what was missed."

## Permissions for scheduled tasks

Each scheduled task has its own [permission mode](/docs/en/desktop#choose-a-permission-mode), which you can set when creating or editing the task. Allow rules from `~/.claude/settings.json` also apply to scheduled task sessions. If a run stalls on a permission prompt, answer it in [the run's session](#find-a-runs-session).

To avoid stalls, click **Run now** after creating a task, watch for permission prompts, and select "always allow" for each one. Future runs skip most of those prompts. You can review and revoke these approvals from the task's detail page. File edits are an exception: if you select "always allow" on a file edit in the task's folder, only that session moves to **Accept edits**. To cover future runs, set the task's permission mode to **Accept edits**.
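
Allow rules in `~/.claude/settings.json` are another way to cover prompts ahead of time. This minimal sketch adds rules to the file's JSON text without duplicating existing ones. It assumes the rules live in a `permissions.allow` array, so confirm the key and rule syntax against the settings reference. The `add_allow_rules` helper and the sample rules are hypothetical.

```python
import json
from typing import List


def add_allow_rules(settings_text: str, rules: List[str]) -> str:
    """Hypothetical helper: return settings JSON with the extra allow rules."""
    settings = json.loads(settings_text or "{}")
    # Assumption: allow rules are strings in settings["permissions"]["allow"].
    allow = settings.setdefault("permissions", {}).setdefault("allow", [])
    for rule in rules:
        if rule not in allow:  # keep existing rules and skip duplicates
            allow.append(rule)
    return json.dumps(settings, indent=2)


# Hypothetical rules for a task that checks Git state and runs a linter.
current = '{"permissions": {"allow": ["Bash(git status)"]}}'
updated = add_allow_rules(current, ["Bash(git status)", "Bash(npm run lint)"])
print(updated)
```

Rules in this file aren't limited to one task, so keep them narrow. The sketch prints the result instead of writing it so you can review the change first.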

MCP tools marked [`requiresUserInteraction`](/docs/en/mcp#require-approval-for-a-specific-tool) prompt on every call and don't offer an always-allow option. Runs that call these tools stall each time.
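
To estimate where an unattended run could stall, compare the tools it calls against the tools marked `requiresUserInteraction`. This is a simplified sketch that ignores the task's permission mode. The `likely_stalls` helper and the tool names are hypothetical.

```python
from typing import List, Set


def likely_stalls(calls: List[str], interactive: Set[str]) -> List[str]:
    """Hypothetical helper: return the tool calls that prompt on every call."""
    stalls = []
    for tool in calls:
        if tool in interactive:
            stalls.append(tool)  # prompts on every call, with no always-allow option
    return stalls


# Hypothetical tool names.
planned_calls = ["read_calendar", "send_message", "read_inbox"]
print(likely_stalls(planned_calls, {"send_message"}))
# ['send_message']
```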

## Manage scheduled tasks

In the **Code** tab, click **Scheduled** in the sidebar, then click a task in the list to open its detail page. From here you can:

* **Run now**: start the task immediately without waiting for the next scheduled time
* **Status**: toggle between Active and Paused to pause or resume scheduled runs
* **Edit**: change the instructions, schedule, folder, or other settings
* **Review history**: see every past run, including skipped runs. Hover over a skipped entry to see why it was skipped: your computer was asleep, the previous run was still in progress, or other scheduled tasks were already running. Click **Show more** to load older entries.
* **Review allowed permissions**: see and revoke saved tool approvals for this task from the **Always allowed** panel
* **Delete**: remove the task. The sessions the task created are [archived](/docs/en/desktop#organize-and-find-sessions), not deleted. The folder holding the task's `SKILL.md` file stays on disk at `~/.claude/scheduled-tasks/<task-name>/`, or at `scheduled-tasks/<task-name>/` under [`CLAUDE_CONFIG_DIR`](/docs/en/env-vars) if you set that variable. To remove that folder, delete it yourself.
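
Since **Delete** leaves the task's folder on disk, you may want to list the folders that no longer match a task. This minimal sketch resolves the location described above and only prints candidates. The function names and the `dependency-audit` entry are hypothetical, and you supply the names of the tasks you still have.

```python
import os
from pathlib import Path
from typing import List, Mapping, Set


def tasks_root(env: Mapping[str, str] = os.environ) -> Path:
    """Hypothetical helper: the folder that holds one subfolder per task."""
    config_dir = env.get("CLAUDE_CONFIG_DIR")
    base = Path(config_dir) if config_dir else Path.home() / ".claude"
    return base / "scheduled-tasks"


def leftover_folders(root: Path, current_tasks: Set[str]) -> List[Path]:
    """Hypothetical helper: task folders whose names aren't in current_tasks."""
    if not root.is_dir():
        return []
    return sorted(
        folder
        for folder in root.iterdir()
        if (folder / "SKILL.md").is_file() and folder.name not in current_tasks
    )


# Hypothetical task name. Replace it with the folder names of your own tasks.
for leftover in leftover_folders(tasks_root(), {"dependency-audit"}):
    print(leftover)
```

Completed one-time tasks can be hidden from the task list, so check each printed folder before you delete it.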

You can also manage tasks by asking Claude, letting a task update itself, or editing a task's prompt on disk:

* **Ask Claude**: list, create, edit, and pause tasks by asking Claude in a local Desktop session. For example, "pause my dependency-audit task" or "show me my scheduled tasks."
* **Let a task update itself**: a task can change its own schedule or prompt with the `update_scheduled_task` MCP tool. To allow this, click **Run now** and approve the call each time.
* **Edit the prompt on disk**: open `~/.claude/scheduled-tasks/<task-name>/SKILL.md`, or `scheduled-tasks/<task-name>/SKILL.md` under [`CLAUDE_CONFIG_DIR`](/docs/en/env-vars) if you set that variable. The file uses YAML frontmatter for `name` and `description`, with the prompt as the body. Changes take effect on the next run. The schedule, folder, and enabled state are not in this file: change them through the **Edit** form or ask Claude.
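
When you edit `SKILL.md` on disk, change the body and leave the frontmatter intact. A minimal sketch follows, assuming the frontmatter sits between two `---` lines at the top of the file. The `replace_prompt` helper and the sample file contents are hypothetical.

```python
def replace_prompt(skill_md: str, prompt: str) -> str:
    """Hypothetical helper: keep the frontmatter and swap in a new prompt."""
    lines = skill_md.splitlines()
    # Assumption: frontmatter opens on line one and closes at the next "---".
    if not lines or lines[0] != "---":
        raise ValueError("SKILL.md doesn't start with frontmatter")
    end = lines.index("---", 1)  # raises ValueError if it never closes
    frontmatter = "\n".join(lines[: end + 1])
    return f"{frontmatter}\n\n{prompt.strip()}\n"


# Hypothetical file contents.
original = """---
name: daily-code-review
description: Review recent commits
---

Review today's commits.
"""

new_prompt = (
    "Only review today's commits. If it's after 5pm, skip the review "
    "and post a summary of what was missed."
)
edited = replace_prompt(original, new_prompt)
print(edited)
```

To apply the change, read the task's `SKILL.md`, pass its text to `replace_prompt`, and write the result back to the same path.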

If a local one-time task that has already run isn't on the **Scheduled tasks** page, click the sort icon above the list and select **Include completed**.

## Related resources

* [Cloud scheduled tasks](/docs/en/routines): run tasks in the cloud on a schedule, via API call, or in response to GitHub events, even when your computer is off
* [Run prompts on a schedule](/docs/en/scheduled-tasks): session-scoped scheduling with `/loop` in the CLI
* [Claude Code GitHub Actions](/docs/en/github-actions): run Claude on a schedule in CI instead of on your machine
* [Use Claude Code Desktop](/docs/en/desktop): the full Desktop app guide