# SSH sessions in Claude Desktop
Source: https://code.claude.com/docs/en/desktop-ssh

Run Claude Code on a remote machine over SSH from Claude Desktop, and leave a task running there.

An SSH session runs Claude Code on a remote machine, such as a dev box or a cloud VM, while you work in Claude Desktop on your computer. Use one to work with the code on that machine, or to leave a task running after you close your laptop.

> [!NOTE]
>
> If your organization runs Desktop on a [third-party provider](/docs/en/third-party-integrations), such as Amazon Bedrock, follow the [third-party SSH guide](https://claude.com/docs/third-party/claude-desktop/ssh-remote-sessions) to set up SSH sessions.

## Remote machine requirements

To start an SSH session, you need a remote machine that you can log in to with `ssh` from a terminal on your computer.

The remote machine also needs the following:

| Component | Requirement |
| - | - |
| Platform | Linux, macOS, or Windows on x86_64 or arm64, meeting the [system requirements](/docs/en/setup#system-requirements). If the remote machine runs Windows, check [what works differently](/docs/en/desktop-ssh-admin#windows-remote-machines). |
| SSH server | SFTP enabled |
| Home directory | About 1 GB free, on a file system that isn't mounted `noexec`. When you first connect, Claude Desktop installs Claude Code and a [helper program](/docs/en/desktop-ssh-admin#what-claude-desktop-puts-on-a-remote-machine) in `~/.claude/remote/`. |
| Shell | The shell set for your account has to [run commands sent over SSH](/docs/en/desktop-ssh-troubleshooting#failure-after-login). |
| Network | The [network access that Claude Code requires](/docs/en/network-config#network-access-requirements). If the remote machine runs Linux and needs a proxy or a CA certificate, [set it for SSH sessions](/docs/en/desktop-ssh-troubleshooting#set-a-proxy-or-a-ca-certificate-for-ssh-sessions). |
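
To check the platform and home directory requirements before you connect, you can run a script like this minimal sketch. It assumes a Linux or macOS remote machine with a POSIX shell. The file name `preflight.sh` and both function names are hypothetical, and the sketch treats "about 1 GB" as 1,048,576 KB.

```shell
# preflight.sh (hypothetical name): run this on the remote machine.

# Succeeds if directory $1 has at least $2 KB available.
has_free_kb() {
  # df -Pk reports 1024-byte blocks; column 4 is the available space.
  avail=$(df -Pk "$1" | awk 'NR == 2 { print $4 }')
  [ "$avail" -ge "$2" ]
}

# Succeeds if a program stored in directory $1 can run.
# This fails on a noexec mount, or if the directory isn't writable.
can_exec_in() {
  probe=$(mktemp "$1/.exec-probe.XXXXXX") || return 1
  printf '#!/bin/sh\nexit 0\n' > "$probe"
  chmod +x "$probe"
  rc=0
  "$probe" 2>/dev/null || rc=$?
  rm -f "$probe"
  return "$rc"
}

echo "platform: $(uname -s) $(uname -m)"
# Assumption: "about 1 GB" means 1048576 KB.
if has_free_kb "$HOME" 1048576; then echo "disk: ok"; else echo "disk: under 1 GB free"; fi
if can_exec_in "$HOME"; then echo "exec: ok"; else echo "exec: can't run programs here"; fi
```

Run it with `ssh devbox sh -s < preflight.sh`, which also shows whether your shell runs commands sent over SSH. Linux reports arm64 as `aarch64`. If you log in with a key that doesn't prompt, `echo pwd | sftp -b - devbox` tests SFTP.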

## Connect to a remote machine and start a session

To start a session on a remote machine, add an SSH connection in Claude Desktop, choose a folder on that machine, and send your task.

> [!WARNING]
>
> Only connect to machines that you trust. Someone who has taken over the remote machine can act as you in Claude, even after you disconnect. While you're connected, they can also use some of Claude's tools on your own computer.

To connect and start a session, follow these steps:

**1. Open the Add SSH connection dialog**

In Desktop's **Code** tab, open the [environment selector](/docs/en/desktop#start-a-session), whose tooltip reads **Runs on** or **Environment**. If the selector is hidden, open the folder menu, the first control under the prompt box, then the **Environments** submenu.

Select **Add SSH connection**. If you don't see it, open the **Other machines** submenu first.

**2. Enter the host**

In the **SSH host** field, enter one of the following:

* A name from `~/.ssh/config`, such as `devbox`
* A `user@hostname` address, such as `dev@build.example.com`
* An `ssh` command that sets only a port, a user, or a key file, such as `ssh -p 2222 -i ~/.ssh/id_ed25519 dev@build.example.com`

For any other `ssh` option, such as `-J`, use a `Host` entry in [`~/.ssh/config`](#use-your-ssh-configuration).

**3. Test the connection**

Select **Test connection**.

While Desktop connects, it can show these dialogs:

* `Connect to SSH host?`: select **Connect** only for a host that you trust
* `Connect to <host> for the first time?`: [check the host key](#check-a-remote-machines-host-key) before you select **Trust and connect**
* A login prompt, if `ssh` needs one: enter the password, key passphrase, or one-time code

If `Connection failed` appears, see [Troubleshoot SSH sessions](/docs/en/desktop-ssh-troubleshooting).

**4. Save the connection**

Select the **Add SSH connection** button.

**5. Choose the project folder**

In the **Select remote folder** dialog, open the folder that contains your code, then select **Select folder**.

If you don't see the dialog, select **Choose folder** beside the environment selector. If a menu opens, select **Folders** if you see it, then the **Open a folder on** item for your connection.

**6. Answer the workspace trust dialog**

If Desktop asks `Trust this workspace?`, select **Trust workspace** if you trust the folder's contents.

**7. Start the session**

Type your task in the prompt box and press **Enter**.

### Open a dev server on the remote machine

To open the remote machine's dev server in your browser, [forward its port](/docs/en/desktop-ssh-troubleshooting#reach-a-port-on-the-remote-machine) to your computer.
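
One way to do this is a plain OpenSSH local forward, run in a terminal on your computer. This is a minimal sketch: the `forward_port` helper is hypothetical, and it assumes the dev server listens on `localhost` on the remote machine.

```shell
# Hypothetical helper: forward_port HOST REMOTE_PORT [LOCAL_PORT]
forward_port() {
  host=$1
  remote_port=$2
  local_port=${3:-$2} # default to the same port number locally
  # -N runs no remote command; -L maps the local port to the remote one.
  # ExitOnForwardFailure stops ssh if the local port is already in use.
  # Assumption: the dev server listens on localhost on the remote machine.
  ssh -N -o ExitOnForwardFailure=yes \
    -L "${local_port}:localhost:${remote_port}" "$host"
}
```

For example, if the server uses port 3000, run `forward_port devbox 3000`, leave it running, and open `http://localhost:3000`.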

### Set the worktree folder on an existing connection

To choose where Desktop creates [worktrees](/docs/en/desktop#run-a-session-in-its-own-worktree) on a remote machine, follow these steps:

1. In the [environment selector](/docs/en/desktop#start-a-session), hover over the connection under **SSH** or **Other machines**, and click the gear icon. If you see **Edit connection…**, select it.
2. In the **Worktree folder** field, enter a folder on the remote machine, such as `~/worktrees`, and select **Save changes**.

On a Windows remote machine, or if your organization restricts which folders sessions may use, Desktop keeps worktrees inside the project folder.

### Check a new host key

A host key proves which machine you're connecting to. To check a new host key, compare the fingerprint that Claude Desktop or `ssh` shows with the machine's own fingerprint.

Desktop's dialog or the `ssh` message names the machine, which can be a [jump host](#use-your-ssh-configuration). To get that machine's own fingerprint, do one of the following:

* **Someone else manages the machine**: ask them for its host key fingerprint
* **You manage it, and it runs Linux or macOS**: run `ssh-keygen -lf /etc/ssh/ssh_host_ed25519_key.pub` on the machine, at its console or over a connection that you already trust. If you were shown an ECDSA or RSA key, replace `ed25519` with `ecdsa` or `rsa`.

If the fingerprints match, select **Trust and connect** or **Trust new key** in Desktop, or answer `yes` in the terminal.

> [!WARNING]
>
> If the fingerprints differ, or you can't check them, don't connect: something may be intercepting the connection.
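
Long fingerprints are easy to misread, so you can let the shell compare them. This minimal sketch runs on the machine that you manage. The `fingerprint_matches` helper is hypothetical, and it assumes you were shown a fingerprint in the same `SHA256:` form that `ssh-keygen -l` prints.

```shell
# Hypothetical helper: reads one line of `ssh-keygen -lf` output on stdin
# and compares it with $1, the fingerprint that you were shown.
fingerprint_matches() {
  # The line holds the key size, the fingerprint, then the comment and type.
  read -r _bits actual _rest
  # Assumption: $1 uses the same SHA256: form as ssh-keygen.
  if [ -n "$1" ] && [ "$actual" = "$1" ]; then
    echo "match"
  else
    echo "mismatch: don't connect" >&2
    return 1
  fi
}
```

To use it, pipe the output of the `ssh-keygen -lf` command into `fingerprint_matches` and pass the fingerprint that you were shown as the argument.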

### Use your SSH config, keys, or a jump host

Claude Desktop connects by running the `ssh` program on your computer, except in some cases on Windows, so it uses your SSH config, keys, SSH agent, and jump host.

Enter the name of a `Host` entry in the **SSH host** field to connect with that entry's settings, such as `IdentityFile`, `CertificateFile`, `ProxyCommand`, and [`ProxyJump`](/docs/en/desktop-ssh-troubleshooting#timeout-through-a-jump-host). Kerberos sign-in works too, if you've turned it on for the remote machine in your SSH config.
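
As a minimal sketch, the following drafts a `Host` entry that goes through a jump host, the config equivalent of `ssh -J`. It reuses the example host, user, port, and key from this page. The jump host `jump.example.com` and the `show_resolved` helper are hypothetical.

```shell
# Draft the entry in a temporary file so ~/.ssh/config isn't touched yet.
# Assumption: jump.example.com is a placeholder for your jump host.
conf=$(mktemp)
cat > "$conf" <<'EOF'
Host devbox
    HostName build.example.com
    User dev
    Port 2222
    IdentityFile ~/.ssh/id_ed25519
    ProxyJump jump.example.com
EOF

# Hypothetical helper: print the settings that ssh resolves for host $1.
# -G prints the configuration and exits without logging in.
show_resolved() {
  ssh -G -F "$conf" "$1" | grep -E '^(hostname|user|port|identityfile|proxyjump) '
}
```

Run `show_resolved devbox` to check the draft, copy the entry into `~/.ssh/config`, and enter `devbox` in the **SSH host** field. For most settings `ssh` uses the first value it finds, so put the entry above any `Host *` block.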

> [!NOTE]
>
> If you sign in with a Claude account on Windows, Desktop can use its built-in SSH client instead of `ssh`, for example when you installed Desktop from the Microsoft Store. To use setups such as `ProxyJump`, Kerberos, and SSH certificates (`CertificateFile`), [connect through Microsoft's OpenSSH client](/docs/en/desktop-ssh-troubleshooting#connect-on-windows-without-the-openssh-client).

Forwarding and `RemoteCommand` work differently from `ssh` in a terminal:

* **Forwarding**: Desktop turns off agent, port, and X11 forwarding on its connection to the remote machine. See [what can stay on](/docs/en/desktop-ssh-admin#forwarding-that-desktop-doesnt-turn-off).
* **`RemoteCommand`**: Desktop skips it. If you use it to get into a container, see [Sessions in a container](/docs/en/desktop-ssh-troubleshooting#sessions-in-a-container).
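
To see whether a host relies on any of these settings, you can filter the configuration that `ssh -G` resolves. This is a minimal sketch with a hypothetical `affected_settings` helper. It lists only the forwarding and `RemoteCommand` settings named in the list above, not everything that might differ in Desktop.

```shell
# Hypothetical helper: list forwarding and RemoteCommand settings for host $1.
affected_settings() {
  # ssh -G prints one lowercase keyword and its value per line.
  ssh -G "$1" | awk '
    $1 ~ /^(localforward|remoteforward|dynamicforward|remotecommand)$/ { print }
    $1 ~ /^(forwardagent|forwardx11)$/ && $2 != "no" { print }
  '
}
```

If `affected_settings devbox` prints nothing, your config doesn't turn on any of these settings for that host.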

## Use your plugins, MCP servers, skills, and hooks in an SSH session

Claude Desktop brings part of your setup to an SSH session, and you set up the rest on the remote machine.

### Plugins, connectors, and MCP servers from Desktop

In an SSH session, you can use plugins, connectors, and MCP servers from Claude Desktop as follows:

* **Plugins and skills**: Desktop copies most of your enabled [user-scope](/docs/en/plugins/install#choose-an-install-scope) plugins, and most of your Claude account's [plugins](/docs/en/plugins/install#plugins-from-your-claude-ai-account) and [skills](/docs/en/skills#how-synced-skills-behave), to the remote machine. The session lists the plugins that Desktop omitted. If a plugin's hooks don't run in the session, see [Plugin hooks that don't run in an SSH session](/docs/en/desktop-ssh-troubleshooting#plugin-hooks-that-dont-run-in-an-ssh-session).
* **[Connectors](/docs/en/desktop#connect-external-tools) from your Claude account**: these work while Desktop is connected to the remote machine
* **MCP servers from `claude_desktop_config.json`**: most of these servers start on the remote machine, so install the commands that they run on that machine. If a server is missing from the session, [find out why](/docs/en/desktop-ssh-troubleshooting#mcp-servers-that-are-missing-or-wait-for-sign-in).

> [!WARNING]
>
> Desktop copies plugin and skill files as they are, and sends the arguments and `MCP_` environment variables of the MCP servers in `claude_desktop_config.json` to the remote machine. Keep secrets out of them unless you trust the machine with those secrets.
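
To find the MCP server commands that you still need to install, you can look each one up on the remote machine. This minimal sketch assumes `jq` on your computer, a POSIX shell on the remote machine, and a config file that lists servers under `mcpServers` with a `command` field. The `missing_mcp_commands` helper is hypothetical.

```shell
# Hypothetical helper: missing_mcp_commands CONFIG_FILE HOST
# Prints each server command that the remote shell can't find.
missing_mcp_commands() {
  config=$1
  host=$2
  # Assumption: servers are under .mcpServers, each with a .command string
  # that contains no single quote.
  jq -r '.mcpServers[]? | .command // empty' "$config" | sort -u |
    while IFS= read -r cmd; do
      # -n keeps ssh from consuming the rest of the command list on stdin.
      # A failed connection also makes the command show up as missing.
      ssh -n "$host" "command -v '$cmd' >/dev/null" || echo "$cmd"
    done
}
```

Treat the result as a hint: the `PATH` that a command sent over SSH sees might not match the one that the session uses.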

### Set up skills, hooks, MCP servers, and Git credentials

Claude Desktop doesn't copy the following from your computer, so set them up on the remote machine, then start a new session:

* **Skills in `~/.claude/skills/`**: copy the folder to `~/.claude/` on the remote machine
* **Hooks and settings in `~/.claude/settings.json`**: copy them into the same file on the remote machine. Copy your hook scripts too, and update the script paths in your hooks.
* **MCP servers in `~/.claude.json` or a project's `.mcp.json`**: add them to the same file on the remote machine, and install the commands that they run on that machine
* **Git credentials**: set up a credential on the remote machine for commands that need one, such as `git push`, because Desktop connects with SSH agent forwarding off

Only the SSH session itself is signed in through Desktop, so if a hook or script runs `claude`, [sign in to Claude Code](/docs/en/authentication) on the remote machine too. That sign-in is saved on the remote machine until you log out there.
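
Copying your skills folder can be sketched as follows. The `copy_skills` helper is hypothetical, and it assumes `tar` on both machines and a POSIX shell on the remote one.

```shell
# Hypothetical helper: copy ~/.claude/skills/ to ~/.claude/ on host $1.
# Files with the same path on the remote machine are overwritten.
copy_skills() {
  # The single quotes make ~ expand on the remote machine, not locally.
  tar -C "$HOME/.claude" -cf - skills |
    ssh "$1" 'mkdir -p ~/.claude && tar -C ~/.claude -xf -'
}
```

Run `copy_skills devbox`, then start a new session. The sketch leaves `~/.claude/settings.json` alone, because copying the whole file would replace the remote settings and carry over local script paths.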

## Continue an SSH session from your phone or browser

To continue an SSH session from your phone or a browser, first check the [Remote Control requirements](/docs/en/remote-control#requirements). Then send the session's first message in Desktop and [connect the session to Remote Control](/docs/en/desktop#control-which-sessions-appear-on-your-other-devices).

In an SSH session, sign-in and long tasks work as follows:

* **Sign-in on the remote machine**: Desktop signs the session in with your Claude account, so you don't sign in to Claude Code there. To run `claude remote-control` yourself in a shell on the remote machine, sign in there first.
* **Long or overnight tasks**: [keep Desktop running, signed in, and connected to the remote machine](#keep-a-task-running-overnight).

## Leave a task running

When you close your laptop, go offline, or quit Claude Desktop, your task can keep running on the remote machine. If you archive or delete the session while Desktop is connected, the task stops.

The task also stops if the remote machine restarts, or if that machine ends your processes when your SSH connection closes:

* **Linux remote machine**: ask the machine's administrator whether systemd-logind's `KillUserProcesses` setting is `yes` and applies to your user. If so, ask them to [exempt your user](/docs/en/desktop-ssh-admin#when-the-processes-stop).
* **[Windows remote machine](/docs/en/desktop-ssh-admin#windows-remote-machines)**: with Microsoft's OpenSSH Server 9.5, your task keeps running when the connection closes. With another version or SSH server, keep Desktop connected while the task runs, unless you know that the SSH server lets a program outlive the connection that started it.
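
On a Linux remote machine, you might be able to read the logind values yourself before you ask the administrator. This minimal sketch assumes the machine runs systemd-logind, has `busctl`, and lets your user read these properties. The `logind_kill_settings` helper is hypothetical.

```shell
# Hypothetical helper: print logind's process-killing settings on host $1.
# Assumption: the remote machine runs systemd-logind and has busctl.
logind_kill_settings() {
  for prop in KillUserProcesses KillOnlyUsers KillExcludeUsers; do
    printf '%s: ' "$prop"
    ssh -n "$1" busctl get-property org.freedesktop.login1 \
      /org/freedesktop/login1 org.freedesktop.login1.Manager "$prop"
  done
}
```

For `KillUserProcesses`, `b true` corresponds to `yes`. The `KillOnlyUsers` and `KillExcludeUsers` lists override that setting for individual users, so check whether your user name appears in either.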

### Free memory on the remote machine

To free the memory that a finished SSH session still uses on the remote machine, [archive the session](/docs/en/desktop#archive-a-session) while Claude Desktop is connected to that machine. To have Desktop archive old sessions for you, turn on the [**Archive inactive sessions** setting](/docs/en/desktop#archive-a-session).

### Keep a task running overnight

If you sign in with a Claude account, Claude Desktop signs Claude Code in on the remote machine, and a task waits or stops when that sign-in expires. Some plans and organizations get a sign-in that lasts up to 30 days. If yours is one of them, you get the longer sign-in the next time you sign in to Desktop with an SSH connection saved.

Desktop doesn't show whether you have the longer sign-in, so do one of the following before you leave:

* **The task needs six hours or less**: before you close your laptop or quit Desktop, send your last message, then wait two minutes after Claude starts to respond, so that Desktop can renew the sign-in.
* **The task needs more than six hours**: keep Desktop running and connected, and your computer awake and online with the lid open, so that Desktop can renew the sign-in. For the machine and any jump host, use a login that doesn't ask for a password, passphrase, or code, so that Desktop can reconnect after a network loss.

Desktop also doesn't show how much time the sign-in has left, so for a task that must not stop, start a [cloud session](/docs/en/desktop#run-long-running-tasks-in-the-cloud) instead.
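
If you keep Desktop connected overnight, you can test ahead of time whether your logins work without a prompt. This minimal sketch uses OpenSSH's `BatchMode`, which makes `ssh` fail instead of asking. The `check_unattended` helper is hypothetical, and it assumes Desktop connects with the same `ssh` program and config.

```shell
# Hypothetical helper: check_unattended HOST...
# Fails if any host can't be reached without a prompt.
check_unattended() {
  result=0
  for host in "$@"; do
    code=0
    # RemoteCommand=none lets `true` run even if the config sets a command.
    ssh -n -o BatchMode=yes -o ConnectTimeout=10 -o RemoteCommand=none \
      "$host" true || code=$?
    # ssh exits with 255 for its own errors, such as a failed login.
    # Other codes come from the remote side, after the login succeeded.
    if [ "$code" -eq 255 ]; then
      echo "$host: needs a prompt or is unreachable"
      result=1
    else
      echo "$host: ok"
    fi
  done
  return "$result"
}
```

List any jump host on its own, before the machine behind it, because `-o` options on the command line apply only to the destination. A key held by your SSH agent passes this check, so make sure the agent keeps the key for the whole task.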

### Reduce permission prompts and questions

Claude can stop to ask you something in every permission mode. To have Claude ask less often while you're away, do one or both of the following:

* **Allow more steps**: choose [Auto mode](/docs/en/desktop#choose-a-permission-mode), or add [allow rules](/docs/en/permissions#manage-permissions) to `~/.claude/settings.json` on the remote machine
* **Deny steps that need your approval**: before you start the session, set [`permissions.denyInsteadOfPrompting`](/docs/en/settings-reference#permissions-denyinsteadofprompting) to `true` in the remote machine's `~/.claude/settings.json`. This setting requires Claude Code v2.1.319 or later on the remote machine.

If you set the `permissions.denyInsteadOfPrompting` key, remove it when you're back. Until then, Claude Code denies steps that need your approval and [omits its question and plan tools](/docs/en/settings-reference#what-else-denyinsteadofprompting-stops).
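
Setting and removing the key can be sketched as a small toggle that you run on the remote machine. The `deny_prompts` helper is hypothetical. It assumes `jq` is installed there and that the dotted name refers to a key nested in the `permissions` object.

```shell
# Hypothetical helper: deny_prompts on|off
# Edits ~/.claude/settings.json and keeps the other settings.
deny_prompts() {
  # Assumption: the dotted name maps to a key inside "permissions".
  case $1 in
    on) filter='.permissions.denyInsteadOfPrompting = true' ;;
    off) filter='del(.permissions.denyInsteadOfPrompting)' ;;
    *) echo "usage: deny_prompts on|off" >&2; return 2 ;;
  esac
  file="$HOME/.claude/settings.json"
  mkdir -p "$HOME/.claude"
  [ -s "$file" ] || echo '{}' > "$file" # start from an empty object
  # Write to a temporary file first so a jq error can't empty the settings.
  tmp=$(mktemp) && jq "$filter" "$file" > "$tmp" && mv "$tmp" "$file"
}
```

Run `deny_prompts on` before you start the session and `deny_prompts off` when you're back.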

### Prepare a task before you disconnect

The following can delay or end a task while you're away, or keep Claude Desktop from reconnecting to it:

* **Desktop updates**: update Desktop before you start a long task, because it can't always reconnect to a task that was running when it updated
* **Worktrees**: start the session without a [worktree](/docs/en/desktop#run-a-session-in-its-own-worktree), because edits in a worktree can fail while Desktop is disconnected
* **Folder restrictions**: if your organization restricts which folders sessions may use, keep Desktop connected, because Claude can otherwise fail to edit or read files
* **Workflows**: keep Desktop connected if the task starts a [workflow](/docs/en/workflows), because a new workflow can fail while Desktop is disconnected
* **Login nodes**: if your **SSH host** leads to several machines, such as a cluster's login nodes, save one machine's hostname instead, so Desktop reconnects to the machine running the task
* **[Connectors](/docs/en/desktop#connect-external-tools)**: keep Desktop connected if the task calls a connector, because connector calls usually go through Desktop and can fail while Desktop is disconnected
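
To find out whether your **SSH host** leads to several login nodes, you can connect a few times and collect the hostnames. This is a minimal sketch: the `landing_hosts` helper and its default of five tries are hypothetical, and it assumes the remote machines support `hostname -f`.

```shell
# Hypothetical helper: landing_hosts HOST [TRIES]
# Prints each distinct machine that HOST led to.
landing_hosts() {
  i=0
  while [ "$i" -lt "${2:-5}" ]; do # assumption: five tries by default
    # ControlPath=none opens a new connection instead of reusing a shared one.
    ssh -n -o ControlPath=none "$1" hostname -f
    i=$((i + 1))
  done | sort -u
}
```

More than one line of output means the name leads to several machines. A single line doesn't rule that out, because a few tries can all land on the same node. Before you save one of the hostnames, check that you can reach it directly with `ssh`.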

### Continue a task when you come back

To continue a task that you left running, open the task's SSH session in Claude Desktop.

If the task stopped before it finished, for example with `Claude Code on <host> stopped when its sign-in ended`, select **Try again** or send a message. If the session shows `Claude can’t edit files`, start a new session.

## Next steps

* [Troubleshoot SSH sessions](/docs/en/desktop-ssh-troubleshooting): look up what Desktop shows if a connection fails or a task stops
* [Manage SSH sessions for your organization](/docs/en/desktop-ssh-admin): restrict which SSH hosts people in your organization can connect to