# Manage SSH sessions for your organization
Source: https://code.claude.com/docs/en/desktop-ssh-admin

Restrict which hosts Claude Desktop connects to over SSH, give your team saved SSH connections, and review what Desktop installs and runs on a remote machine.

To control Claude Desktop's [SSH sessions](/docs/en/desktop-ssh), which run Claude Code on a remote machine, use Claude Code's [managed settings](/docs/en/managed-settings).

Deploy managed settings on users' computers to [limit where sessions run](#limit-where-sessions-run). To [enforce hooks](#enforce-hooks-in-ssh-sessions), deploy managed settings on the remote machine.

> [!NOTE]
>
> This page's steps for users' computers are for users who sign in to Desktop with a Claude account. With a [third-party provider](/docs/en/third-party-integrations), SSH sessions are off by default, and setting the `sshHostAllowlist` key can turn them on. Read the [third-party SSH guide](https://claude.com/docs/third-party/claude-desktop/ssh-remote-sessions) before you deploy any settings key.

## Limit where Claude Desktop runs sessions

To control where Claude Desktop runs Claude Code sessions, deploy one or both of these [managed settings](#where-the-settings-go) keys to each user's computer:

* **Limit SSH sessions to approved hosts**: the [`sshHostAllowlist`](/docs/en/settings-reference#sshhostallowlist) key
* **Turn off local sessions**: the [`disableDesktopLocalSessions`](/docs/en/settings-reference#disabledesktoplocalsessions) key

### Where to put SSH settings

To apply the `sshConfigs`, `sshHostAllowlist`, and `disableDesktopLocalSessions` settings keys, put them in Claude Code's [managed settings](/docs/en/managed-settings#where-each-mechanism-stores-the-policy) on each user's computer. Use Claude Code's mobile device management (MDM) policy if the computer has one. That policy is the `com.anthropic.claudecode` managed preferences domain on macOS, and the `HKLM\SOFTWARE\Policies\ClaudeCode` registry key on Windows.

If the computer has no MDM policy for Claude Code, use the managed settings file, such as `/Library/Application Support/ClaudeCode/managed-settings.json` on macOS.

The following setups affect where to set the keys:

* **An MDM policy and a file on one computer**: if you set any [policy key](/docs/en/managed-settings#how-claude-code-combines-managed-sources) in the MDM policy, Claude Desktop by default ignores the SSH settings keys in the managed settings file, so set them in the policy
* **Server-managed settings**: if you deliver [server-managed settings](/docs/en/server-managed-settings), set the keys there and on each computer
* **Desktop's device management policy**: keep the keys out of Desktop's [device management policy](/docs/en/desktop#device-management-policies), which is separate from Claude Code's MDM policy. With a Claude account, Desktop ignores them there.

### Give your team saved SSH connections

To give every user a saved SSH connection, add an entry to the `sshConfigs` key in [managed settings](#where-the-settings-go).

The following example adds one connection:

```json managed-settings.json
{
  "sshConfigs": [
    {
      "id": "shared-dev-vm",
      "name": "Shared Dev VM",
      "sshHost": "dev.example.com"
    }
  ]
}
```

If you add a `user@` prefix to the `sshHost` value, Claude Desktop logs in as that username. Otherwise, Desktop uses the `User` value for that host in each user's `~/.ssh/config`, and falls back to the user's local username if none is set.
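
To preview which username a connection is likely to use, you can follow the same order in a shell. This is a minimal sketch, not Desktop's own logic. The `login_user` helper is hypothetical, and it assumes that the `user` line from `ssh -G` reflects the `User` value and the local username fallback.

```shell
# Hypothetical helper: print the username that an sshHost value likely logs in as.
login_user() {
  case $1 in
    # An explicit user@ prefix wins.
    *@*) printf '%s\n' "${1%@*}" ;;
    # Assumption: ssh -G prints the configured User, or else the local username.
    *) ssh -G "$1" | awk '$1 == "user" { print $2 }' ;;
  esac
}

login_user dev@dev.example.com   # prints: dev
```

Run `login_user dev.example.com` on a user's computer to see the result for a value with no prefix.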

Deploying connections doesn't limit users to them, because users can add `sshConfigs` entries to their `~/.claude/settings.json` file. To limit which hosts Desktop connects to, [restrict hosts](#restrict-hosts-or-turn-ssh-sessions-off).

### Restrict hosts, or turn SSH sessions off

To limit Claude Desktop's SSH sessions to approved hosts, list hostname patterns in the `sshHostAllowlist` key of your [managed settings](#where-the-settings-go). Desktop then refuses to connect to a host if the `hostname` that `ssh -G` prints for it matches no pattern. The [jump hosts](#allow-jump-hosts) that Desktop checks have to match a pattern too.

The following example allows `devboxes.example.com`, its subdomains, and the host `bastion.example.com`:

```json managed-settings.json
{
  "sshHostAllowlist": ["*.devboxes.example.com", "bastion.example.com"]
}
```
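
To try a list against real hosts before you deploy it, you can approximate the check in a shell. This is a sketch of the behavior described here, not Desktop's matcher. The `host_allowed` and `resolved_host` helpers are hypothetical, and they cover the two pattern forms in the example above: `*.name` matches `name` and its subdomains, and a plain hostname matches that exact host.

```shell
# Hypothetical helper: print the hostname that ssh -G resolves for an alias.
resolved_host() {
  ssh -G "$1" | awk '$1 == "hostname" { print $2 }'
}

# Hypothetical helper: succeed if host $1 matches any of the remaining patterns.
# Covers the two forms above: a leading "*." pattern, or an exact hostname.
host_allowed() {
  host=$1
  shift
  for pattern in "$@"; do
    case $pattern in
      '*.'*)
        base=${pattern#??}   # drop the leading "*."
        case $host in
          "$base" | *."$base") return 0 ;;
        esac
        ;;
      "$host") return 0 ;;
    esac
  done
  return 1
}

for candidate in devboxes.example.com a.devboxes.example.com other.example.com; do
  if host_allowed "$candidate" '*.devboxes.example.com' 'bastion.example.com'; then
    echo "allowed: $candidate"
  else
    echo "refused: $candidate"
  fi
done
```

To test an alias from a user's SSH config, pass `"$(resolved_host <alias>)"` as the first argument, because the check uses the resolved hostname and not the alias.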

To turn SSH sessions off, set the `sshHostAllowlist` key to an empty array, `[]`, in every [managed source](/docs/en/managed-settings#how-claude-code-combines-managed-sources).

> [!WARNING]
>
> If you set the list only in server-managed settings, Desktop can allow any host while it doesn't have your organization's settings, so set the same list on each computer. See [Which SSH host allowlists apply](/docs/en/desktop#which-ssh-host-allowlists-apply).

The list governs which hosts Desktop connects to, not network egress. Pair it with your organization's network or zero-trust controls if you need a hard boundary.

Users can still reach another host, for example in these ways:

* **Other Claude Code surfaces**: the Claude Code CLI and IDE extensions don't read the key
* **Commands in a session**: the key doesn't restrict `ssh` commands that Claude runs through the Bash tool
* **A `ProxyCommand` setting**: if a user's SSH config sets `ProxyCommand` in the `Host` entry for a name that you allow, you also allow whatever that command connects to

### Allow jump hosts

If a session on Claude Desktop v3.1623.0 or later fails because a jump host isn't in `sshHostAllowlist`, the session's error details name the hostname to add after `SSH host`:

```text
SSH host "bastion.example.com" is not allowed by your organization's managed settings. It is a jump host on the way to "devbox".
```

Add that hostname, `bastion.example.com` in this example, to `sshHostAllowlist` in every [managed source](/docs/en/managed-settings#how-claude-code-combines-managed-sources) where you set a list. If more than one jump host is missing, the error names one at a time. Then have users quit and reopen Desktop.
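
Because the error names one jump host at a time, it can help to list the candidates up front. This sketch reads the `ProxyJump` value from `ssh -G` and resolves each hop. The `jump_hosts` helper is hypothetical. It doesn't handle IPv6 addresses, `ssh://` URIs, or a jump host that has its own `ProxyJump`.

```shell
# Hypothetical helper: print the resolved hostname of each ProxyJump hop for $1.
jump_hosts() {
  ssh -G "$1" | awk '$1 == "proxyjump" { print $2 }' | tr ',' '\n' |
    while IFS= read -r hop; do
      hop=${hop##*@}   # drop an optional user@ prefix
      hop=${hop%:*}    # drop an optional :port suffix (assumes no IPv6)
      # Keep ssh away from the loop's input while it resolves the alias.
      ssh -G "$hop" </dev/null | awk '$1 == "hostname" { print $2 }'
    done
}
```

Run `jump_hosts devbox` on a user's computer, and treat the error message as the authority if the two disagree.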

> [!WARNING]
>
> An entry can't be limited to jump-host use, so users can also start a session on any host that you list. List only jump hosts that you'd also let users run sessions on.

### Turn off local sessions

Local sessions run Claude Code on the user's computer. To turn them off, set the `disableDesktopLocalSessions` key to the JSON Boolean `true` in [managed settings](#where-the-settings-go). Claude Desktop then also refuses an SSH connection back to the user's computer. The key requires Claude Desktop v1.37937.0 or later.

The following example turns off local sessions, adds one connection, and limits SSH sessions to that connection's host:

```json managed-settings.json
{
  "disableDesktopLocalSessions": true,
  "sshConfigs": [
    {
      "id": "shared-dev-vm",
      "name": "Shared Dev VM",
      "sshHost": "dev.example.com"
    }
  ],
  "sshHostAllowlist": ["dev.example.com"]
}
```

The `disableDesktopLocalSessions` key doesn't affect the following:

* **The CLI**: the `disableDesktopLocalSessions` key doesn't stop a user from running the Claude Code CLI on their own computer
* **Cowork**: the key doesn't apply to [Cowork](https://claude.com/docs/cowork/overview) sessions or Cowork scheduled tasks
* **Cloud sessions**: to turn them off, use the **Cloud sessions** setting under [Admin console controls](/docs/en/desktop#admin-console-controls)

### Check that your SSH settings applied

To check that your SSH settings keys applied, look for their effect in Claude Desktop's environment selector on a computer that you [deployed them](#where-the-settings-go) to:

**1. Open the environment selector**

Restart Desktop, then open the [environment selector](/docs/en/desktop#start-a-session) in the **Code** tab.

**2. Look at what the selector shows**

Applied settings have these effects:

* **A deployed SSH connection**: its name appears under **SSH** or **Other machines**. If it doesn't, open the **SSH**, **More**, or `Show <count> more` row.
* **`disableDesktopLocalSessions` set to `true`**: the computer that you're testing is grayed out or isn't listed
* **`sshHostAllowlist` set to `[]`**: no saved connection is listed, and **Add SSH connection** is gone

**3. Try a host that isn't on your SSH host allowlist**

If you deployed a non-empty allowlist, [add an SSH connection](/docs/en/desktop-ssh#connect-to-a-remote-machine-and-start-a-session) with a hostname that isn't on it, such as `other.example.com`, and select **Test connection**. If the allowlist applied, you see `Connection failed: Blocked by policy`.

If a settings key didn't apply, check [where you put it](#where-the-settings-go). For a managed settings file, check that it's valid JSON and that each user's account can read it.
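
Both file checks can be scripted. This is a minimal sketch that assumes `python3` is installed, and the `check_settings_file` helper is hypothetical. It checks only readability and JSON syntax, not whether the keys are correct.

```shell
# Hypothetical helper: check that $1 is readable by the current user and parses as JSON.
check_settings_file() {
  if [ ! -r "$1" ]; then
    echo "not readable: $1"
    return 1
  fi
  # Assumption: python3 is on the PATH. json.tool fails on invalid JSON.
  if ! python3 -m json.tool "$1" >/dev/null; then
    echo "not valid JSON: $1"
    return 1
  fi
  echo "ok: $1"
}
```

Run it as the user, not as an administrator, for example `check_settings_file "/Library/Application Support/ClaudeCode/managed-settings.json"` on macOS.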

## Review what Claude Desktop installs and runs on a remote machine

By default, Claude Desktop installs Claude Code and a helper program (`server` on Linux and macOS) in `~/.claude/remote/` for each user that it logs in as on the remote machine. Both run as that user, and installing and starting them takes no `sudo`.

### Files, processes, ports, and SSH user account on a remote machine

On Linux or macOS, a Claude Desktop SSH session uses paths in the home directory of the user that Desktop logs in as, including the following:

| Path | Contents |
| - | - |
| `~/.claude/remote/srv/` | The helper program, `server`, in one folder per version |
| `~/.claude/remote/ccd-cli/` | Claude Code, in one file per version |
| `~/.claude/remote/run/` | The helper's socket and log, and the token that Desktop presents to the helper |
| `~/.claude/remote/plugins/` | [Plugins, skills, and MCP server values that Claude Desktop copies](#plugins-and-skills-that-desktop-copies) |
| `~/.claude/uploads/` | Message attachments |
| `~/.claude/` and `~/.claude.json` | Claude Code's data, such as session transcripts |

Claude Code and the programs that it starts can write elsewhere too, for example to `~/.ccd/t/` for temporary files.

The user account, ports, socket, and sign-in work as follows:

* **User**: on the remote machine, review the rights of the user that Desktop logs in as, its `sudo` rules included
* **Ports**: the helper listens on no network port, but Claude Code and the programs that it starts can
* **Socket**: Desktop reaches the helper through the user's SSH connection, over the Unix socket `rpc.sock` under `~/.claude/remote/run/`. Apart from root, other users on a Linux or macOS machine can't connect to that socket, because it has mode 600 and its folder has mode 700.
* **Sign-in**: unless your organization runs Desktop on a [third-party provider](/docs/en/third-party-integrations), Desktop signs Claude Code in on the remote machine for the person who uses Desktop. See [Claude Code sign-in length and offboarding for SSH sessions](#ssh-sign-in-length-and-offboarding).
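
To confirm the socket permissions during a review, you can look for paths whose mode differs from the values above. This is a minimal sketch, and the `unexpected_modes` helper is hypothetical. It searches the whole folder because the exact subfolder that holds `rpc.sock` isn't assumed.

```shell
# Hypothetical helper: print each rpc.sock under $1 that isn't mode 600,
# and each folder holding one that isn't mode 700. No output means no mismatch.
unexpected_modes() {
  find "$1" -name rpc.sock | while IFS= read -r sock; do
    find "$sock" -prune ! -perm 600
    find "$(dirname "$sock")" -prune ! -perm 700
  done
}
```

Run `unexpected_modes "$HOME/.claude/remote/run"` as the user that Desktop logs in as. It also prints nothing when no socket exists, so run it while a session is open.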

#### When Claude Desktop's processes on a remote machine stop

On a Linux or macOS remote machine, Claude Code and the Desktop helper process that it runs under can keep running after Desktop disconnects or quits. If Desktop doesn't connect for 30 days, the helper stops and ends every Claude Code process under it.

The processes can end sooner, for example:

* **At logout**: on a Linux remote machine, if systemd-logind's `KillUserProcesses` setting is `yes` and applies to the user, that user's processes end when the SSH connection closes. To keep tasks running there, exempt the user, for example with the `KillExcludeUsers` setting.
* **After a time that you set**: on a Linux remote machine, you can [limit how long the processes run with no connection](https://claude.com/docs/third-party/claude-desktop/ssh-disconnects#limit-how-long-engines-run-with-no-connection). The linked guide is for third-party providers, but the limit applies with a Claude account too.
* **When the user archives a session**: a session's Claude Code process keeps running after its task is done. To end it, have the user [archive the session](/docs/en/desktop#archive-a-session) while Desktop is connected to the remote machine.
* **When you remove the machine from your [`sshHostAllowlist`](#restrict-hosts-or-turn-ssh-sessions-off)**: Claude Desktop v3.6556.0 or later tries to end the user's sessions there, if it's still connected to the machine when it reads the new list. Desktop can take half an hour or more to read a change.
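
For the logout case, one way to exempt a user is a systemd-logind drop-in file. This sketch only prints the file's contents. The `logind_exemption` helper, the user `alice`, and the drop-in file name are hypothetical.

```shell
# Hypothetical helper: print a logind drop-in that exempts the given users.
# root is listed too, because logind exempts it by default only while the setting is unset.
logind_exemption() {
  printf '[Login]\nKillExcludeUsers=root %s\n' "$*"
}

logind_exemption alice   # alice is a hypothetical user
```

As an administrator, you could save the output as `/etc/systemd/logind.conf.d/claude-desktop.conf`. Check your distribution's `logind.conf` manual page for how to apply the change.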

To stop sessions that keep running, [end any processes that are left on the machine](#remove-desktops-helper-and-claude-code-for-one-user).

#### Remove programs that Claude Desktop installed for one user

To remove Claude Code and Desktop's helper (the `server` process) from a Linux or macOS remote machine for one user, follow these steps:

**1. Quit Desktop**

Quit Desktop on each computer that the user connects from. Desktop installs both programs again the next time it connects, and it can reconnect on its own.

**2. List Claude Code and helper processes**

Log in to the remote machine as that user, and run `pgrep -fl "$HOME/.claude/remote/"`. To find each Claude Code process in the output, look for a path under `ccd-cli/` on macOS, or a version such as `2.1.321-3fb3e65` on Linux.

**3. End Claude Code first**

Run `kill` with the PID of each Claude Code process, and rerun the `pgrep` command until the output shows no Claude Code process. If you end a `server` process first, a command that Claude Code is running can keep running.

**4. End the helper**

Run `kill` with the PID of each `server` process.

**5. End programs that Claude Code left in the background**

Programs that Claude Code left in the background aren't in the `pgrep` output. Look for them with `ps -u "$(id -un)" -f`, and end any that you recognize as started by Claude Code.

**6. Delete the installed files**

Delete `~/.claude/remote/`. To remove Claude Code's data in `~/.claude/` too, see [Remove configuration files](/docs/en/setup#remove-configuration-files).
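
Steps 2 to 4 can be sketched as a script that ends Claude Code before the helper. All of the function names are hypothetical. The sketch assumes that the home path has no spaces and that `pgrep -fl` prints the path or version in the second field, so compare its choices with the `pgrep` output before you rely on it.

```shell
# Hypothetical helpers. List the processes that run from ~/.claude/remote/.
list_remote() { pgrep -fl "$HOME/.claude/remote/"; }

# Assumption: field 2 is a ccd-cli/ path (macOS) or a version (Linux).
claude_pids() { awk '$2 ~ /ccd-cli\// || $2 ~ /^[0-9]+\.[0-9]+\.[0-9]+/ { print $1 }'; }

# Assumption: field 2 is "server" or a path that ends in /server.
helper_pids() { awk '$2 ~ /(^|\/)server$/ { print $1 }'; }

stop_desktop_processes() {
  tries=0
  # End Claude Code first, and repeat until no Claude Code process is listed.
  while pids=$(list_remote | claude_pids) && [ -n "$pids" ]; do
    if [ "$tries" -ge 10 ]; then
      echo "Claude Code is still running, so the helper was left alone" >&2
      return 1
    fi
    kill $pids   # unquoted on purpose, so each PID is its own argument
    sleep 1
    tries=$((tries + 1))
  done
  # End the helper only after Claude Code is gone.
  pids=$(list_remote | helper_pids)
  [ -z "$pids" ] || kill $pids
}
```

Run `stop_desktop_processes` as that user after they quit Desktop. Steps 5 and 6 stay manual, because they need your judgment about what to end and delete.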

### Claude Code sign-in length and offboarding for SSH sessions

With a Claude account, Claude Desktop can sign Claude Code in on a remote machine for up to 30 days, or [your organization's session length](#shorten-the-session-length) if that is shorter. An SSH session can also run on the separate sign-in of Desktop's Code tab, which lasts up to 30 days whatever your organization's session length.

Not every plan and organization gets the sign-in for remote machines, and you can't list which members have it, so plan for each sign-in to last up to 30 days. No setting turns off only the Claude Code sign-in for remote machines. Each member can log out of their own sign-ins at claude.ai under **Settings > Account**, where Desktop's are named **Claude desktop app**.

> [!WARNING]
>
> The sign-in's credential is held on the remote machine, so whoever administers the machine, or shares the user's login there, can read it. Give each person their own account on the remote machine.

#### Shorten your organization's session length for sign-ins

To shorten your organization's session length, set **Shortened session length** under **Security** in [**Organization settings > Organization and access**](https://claude.ai/admin-settings/organization). The setting doesn't shorten the sign-in of Desktop's Code tab. It caps new sign-ins, so an existing sign-in may keep its full length. To end an existing sign-in, [sign the member out](#end-a-members-sign-ins).

#### End a member's sign-ins

To end all of a member's sign-ins to your organization, including those on remote machines, use one of these actions:

* **Sign the member out**: at claude.ai under [**Organization settings > Members**](https://claude.ai/admin-settings/members), open their row's menu and select **Sign out everywhere**. They stay a member.
* **Remove the member**: to offboard someone, remove them on the **Members** page
* **Remove the member through SCIM**: if your identity provider manages membership through [SCIM](https://claude.com/resources/tutorials/claude-enterprise-administrator-guide), remove them there instead. Delete or deactivate them, or take them out of every group mapped to a role.

A removed member's sign-ins normally end within a few minutes. With SCIM, the few minutes start once your identity provider has sent the change.

After the removal, check on the **Members** page that the member is gone. If their email address was changed in your identity provider earlier, look for the earlier address too.

To finish offboarding a member who is still listed, follow these steps:

1. Select **Sign out everywhere** in their row's menu to end their sign-ins.
2. If you use SCIM, have an Owner select **Check for updates** under **Directory sync** on the **Members** page, then **Sync** in the dialog.
3. Check the **Members** page again, after any sync finishes. If they're still listed, [contact Anthropic support](https://support.claude.com/en/articles/9015913-how-to-get-support).

### Plugins, skills, and MCP server values that Claude Desktop copies

Claude Desktop copies most of the user's enabled [user-scope](/docs/en/plugins/install#choose-an-install-scope) plugins, and most of their [Claude account's enabled plugins and skills](/docs/en/desktop-ssh#plugins-connectors-and-mcp-servers-from-desktop), to `~/.claude/remote/plugins/` on the remote machine. Desktop doesn't redact the copies, so it also copies any secret in those files, including a plugin's `.mcp.json` file.

Desktop also sends each MCP server's arguments, and its environment variables that start with `MCP_`, from [`claude_desktop_config.json`](/docs/en/desktop-ssh#plugins-connectors-and-mcp-servers-from-desktop) to the remote machine unchanged. Keep secrets out of them unless you trust the remote machine with those secrets.
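
To see which copied files deserve a closer look, you can search them for words that often sit next to secrets. This is a rough heuristic, not a secret scanner. The `files_to_review` helper and its word list are assumptions, and the search can both miss secrets and flag harmless files.

```shell
# Hypothetical helper: list files under $1, including dotfiles such as .mcp.json,
# that contain a word often found near a secret. The word list is an assumption.
files_to_review() {
  grep -rilE 'token|secret|password|api[_-]?key' "$1"
}
```

Run `files_to_review "$HOME/.claude/remote/plugins"` on the remote machine. It prints file names only, so no secret values appear in the output.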

### Agent, port, and X11 forwarding

On its connection to the remote machine, Claude Desktop leaves the `ForwardAgent`, `ForwardX11`, `LocalForward`, `RemoteForward`, `DynamicForward`, `Tunnel`, and `GSSAPIDelegateCredentials` settings off, whatever the user's SSH config sets. Claude Desktop v4.16336.0 or later also leaves them off in the [terminal](/docs/en/desktop#run-commands-in-the-terminal) and for [commands that start with `!`](/docs/en/interactive-mode#shell-mode-with-prefix).

The cases where some or all forwarding follows the user's SSH config include:

* **A jump host**: at the machine that the connection passes through, Desktop follows the `GSSAPIDelegateCredentials` setting. Remove it for the jump host unless you want it there.
* **A `ProxyCommand` that runs `ssh`**: that `ssh` can forward what the user's SSH config sets for the host that it signs in to. If you don't want that, remove the settings for that host.
* **A shared connection (`ControlMaster` with `ControlPath`)**: on macOS or Linux, a terminal or `!` command that joins the user's shared `ssh` connection keeps whatever that connection forwards. To end that forwarding, open the SSH config on the user's computer and remove the forwarding settings for that connection's host. Then run `ssh -O exit <host>`, which closes the shared connection and everything that uses it.
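
To find the settings to remove in these cases, you can ask `ssh -G` which of them the user's config turns on for a host. This is a minimal sketch, and the `active_forwarding` helper is hypothetical. It assumes that `ssh -G` prints lowercase setting names and prints `no` or `false` for a setting that is off.

```shell
# Hypothetical helper: print the forwarding settings that are on for host $1.
# Assumption: ssh -G prints "no" or "false" for a setting that is off.
active_forwarding() {
  ssh -G "$1" | awk '
    $1 ~ /^(forwardagent|forwardx11|localforward|remoteforward|dynamicforward|tunnel|gssapidelegatecredentials)$/ &&
    $2 != "no" && $2 != "false"'
}
```

Run it on the user's computer for each jump host and each host that a `ProxyCommand` signs in to, for example `active_forwarding bastion.example.com`. It reports the config, not what an open shared connection already forwards.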

### See who connected

To find out who connected to a remote machine, read the SSH server's log on that machine, where a login from Claude Desktop looks like one from a terminal.

While a task still runs on a machine that refuses the user's key, Desktop keeps trying to log in. Each try is a failed login in the server's log.

If the SSH server's log shows connections that close before any login, they can be Desktop's tests of the SSH port. Desktop opens a connection to the port and closes it without sending anything.
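
To summarize the log, you can count successful logins per user and address. This sketch assumes OpenSSH's usual `Accepted <method> for <user> from <address>` log line, and the `count_logins` helper is hypothetical. It skips failed logins and port tests, and it can't tell Desktop's logins from a terminal's.

```shell
# Hypothetical helper: read an sshd log on standard input and print
# "<count> <user> <address>" for successful logins, most frequent first.
count_logins() {
  awk '{
    # Assumption: lines contain "Accepted <method> for <user> from <address>".
    for (i = 1; i + 5 <= NF; i++)
      if ($i == "Accepted" && $(i + 2) == "for" && $(i + 4) == "from")
        count[$(i + 3) " " $(i + 5)]++
  }
  END { for (key in count) print count[key], key }' | sort -rn
}
```

The log's location depends on the distribution, for example `count_logins < /var/log/auth.log`, or `journalctl -u sshd | count_logins` where the service is named `sshd`.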

### Record which files a session reads or writes

To record which files a session reads or writes, audit file access on the remote machine itself, for example with `auditd` on Linux. The SSH server's SFTP log misses files that don't go through the server's SFTP service, for example:

* Files that Claude Code reads and edits directly on the machine
* Some files that Claude Desktop reads, saves, and transfers

File access outside the server's SFTP service bypasses `Subsystem sftp` options, such as `-R` for read-only access.
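
As one possible starting point on Linux, an `auditd` watch rule records access to a folder no matter which program makes it. This sketch only prints the rule. The `audit_rule` helper, the `claude-ssh` key, and the folder are hypothetical, and the sketch assumes a path with no spaces.

```shell
# Hypothetical helper: print an audit watch rule for folder $1.
# -p rwa records reads, writes, and attribute changes.
# -k tags the events with a hypothetical search key.
audit_rule() {
  printf '%s\n' "-w $1 -p rwa -k claude-ssh"
}

audit_rule /home/alice/project   # prints: -w /home/alice/project -p rwa -k claude-ssh
```

As an administrator, you could add the line to a file in `/etc/audit/rules.d/`, load it with `augenrules --load`, and read the events with `ausearch -k claude-ssh`. The rule records every program's access to the folder, not only the session's.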

### Windows remote machines

On a Windows remote machine, use Microsoft's OpenSSH Server. The shell that the SSH server starts can be `cmd.exe`, Windows PowerShell 5.1, or Git Bash.

Claude Code and the [helper program](#what-claude-desktop-puts-on-a-remote-machine) that Claude Desktop installs with it by default work differently than on a Linux or macOS remote machine, including in these areas:

| Area | On a Windows remote machine |
| - | - |
| Sandbox | Claude Code runs on native Windows, where it runs commands [unsandboxed](/docs/en/sandboxing) |
| Tasks while Desktop is disconnected | A task keeps running with Microsoft's OpenSSH Server 9.5, and with any other SSH server that lets a program outlive the connection that started it |
| Leftover processes to check for | After a session ends, check the machine for programs that Claude Code started, because they can keep running. The helper in `~/.claude/remote/` doesn't stop on its own. |

## Refuse SSH sessions that don't load server-managed settings

To refuse SSH sessions that don't load your [server-managed settings](/docs/en/server-managed-settings), set two keys in the [managed settings](/docs/en/managed-settings#where-each-mechanism-stores-the-policy) on each remote machine. Use the machine's Claude Code MDM policy if it has one, or else its managed settings file. If you're adding the machine's first managed settings, see [how they affect limits from Desktop's own policies](#enforce-hooks-in-ssh-sessions).

The keys refuse a session in these cases:

* **Claude Code can't fetch your settings**: set [`forceRemoteSettingsRefresh`](/docs/en/settings-reference#forceremotesettingsrefresh) to `true`. If the machine needs a proxy, [set it up for Claude Code](/docs/en/network-config) first, or no session can start there.
* **The session uses another provider, such as Amazon Bedrock**: set [`allowedProviders`](/docs/en/settings-reference#allowedproviders) to `["anthropic"]`, because these sessions don't fetch your settings
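
The two keys could be combined as in this minimal sketch, which prints the settings for review. The `refusal_settings` helper is hypothetical. The sketch assumes a Linux machine with no managed settings yet, so it also sets `parentSettingsBehavior`.

```shell
# Hypothetical helper: print managed settings that set both keys.
# Assumption: these are the machine's first managed settings.
refusal_settings() {
  cat <<'EOF'
{
  "parentSettingsBehavior": "merge",
  "forceRemoteSettingsRefresh": true,
  "allowedProviders": ["anthropic"]
}
EOF
}

refusal_settings
```

On that machine, you could save the output as `/etc/claude-code/managed-settings.json`. If the file already exists, add the keys to it instead of overwriting it.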

The keys also apply when someone runs Claude Code in a terminal on that machine. Sessions can still start if they use [credentials that don't fetch your settings](/docs/en/server-managed-settings#platform-availability).

## Enforce hooks in SSH sessions

Set [hook](/docs/en/hooks) policy for SSH sessions in [managed settings](/docs/en/managed-settings#where-each-mechanism-stores-the-policy) on the remote machine, not on users' computers, because Claude Code in an SSH session reads that machine's managed settings.

Two conditions change which managed settings Claude Code applies on a remote machine, and which limits from [Claude Desktop's own policies](/docs/en/desktop#device-management-policies) apply there. One machine can meet both:

* **[Server-managed settings](/docs/en/server-managed-settings), or an [MDM policy](/docs/en/managed-settings#where-each-mechanism-stores-the-policy) for Claude Code on the machine**: by default, Claude Code [selects one managed source by rank](/docs/en/managed-settings#how-claude-code-combines-managed-sources) and ignores most keys in lower-ranked sources.

  To make Claude Code apply every managed source, set [`managedSourcesBehavior`](/docs/en/settings-reference#managedsourcesbehavior) to `"merge"` in the highest-ranked source that you deploy. If the machine has an MDM policy, set the key there too, because a session can run without your server-managed settings. [Compose every managed source](/docs/en/managed-settings#compose-every-managed-source) says when merging is safe.
* **The machine itself has no managed settings file or MDM policy yet**: to keep Desktop's limits in effect, set the [`parentSettingsBehavior`](/docs/en/settings-reference#parentsettingsbehavior) key to `"merge"` in the managed settings that you add to the machine. Without that setting, limits that come from [Desktop's own policies](/docs/en/desktop#device-management-policies) can stop applying in Claude Code.

  If you also deliver server-managed settings, Claude Code reads the `parentSettingsBehavior` key from them alone in sessions that they govern. To have Desktop's limits apply in those sessions too, follow [Let an embedding host add policy](/docs/en/managed-settings#let-an-embedding-host-add-policy), which says what else the key lets through.

### Restrict hooks

To run only the hooks that your organization deploys, set the [`allowManagedHooksOnly`](/docs/en/settings-reference#allowmanagedhooksonly) key to `true` in managed settings on the remote machine. Then start a new session.
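
A minimal sketch of those settings follows, printed by a hypothetical `managed_hooks_settings` helper. It assumes that the machine has no managed settings yet, so it also sets `parentSettingsBehavior` to keep Desktop's limits in effect.

```shell
# Hypothetical helper: print managed settings that allow only managed hooks.
# Assumption: these are the machine's first managed settings.
managed_hooks_settings() {
  cat <<'EOF'
{
  "parentSettingsBehavior": "merge",
  "allowManagedHooksOnly": true
}
EOF
}

managed_hooks_settings
```

If the machine already has managed settings, add only the `allowManagedHooksOnly` key to them.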

### Define a plugin's hook that blocks actions on a remote machine

For a plugin's hook to block actions in SSH sessions, define it in managed settings on each remote machine, because Claude Desktop [omits some plugins' hooks](/docs/en/desktop-ssh-troubleshooting#plugin-hooks-in-ssh-sessions) when copying plugins there.

> [!WARNING]
>
> None of the following steps makes the hook tamper-proof. It runs under each user's own login, so a user can get around it, and so can Claude where it's allowed to change that user's files. For a limit that users can't lift, use the machine's own accounts and permissions.

To copy a plugin's hook into managed settings and test it, follow these steps:

**1. Copy the scripts and the hook**

Copy the scripts that the hook runs, and the files that they read, from the plugin to a folder on the remote machine. Copy the hook from the plugin's `hooks/hooks.json` file.

**2. Set permissions on the scripts' folder**

For every user that the hook applies to, grant permission to read the folder and run the scripts. Let only an administrator write to the folder, its contents, or its parent folders.

**3. Install programs and use their full paths**

Install the programs that the scripts call, such as `python3` or `jq`. Refer to each program by a full path that is outside users' folders, and do so everywhere: in the scripts, in their first lines, and in the hook's command.

**4. Move secrets to a file**

Other users of the machine can read the scripts and the hook, so take each secret, such as a token, out of them. Have the script read the secret from a file that only the people the hook applies to can read.

Claude runs as those people, so it can read that file too: use a secret that you're willing to give them and Claude.

**5. Replace the plugin's path and option variables**

Replace the plugin's [variables](/docs/en/plugins/components#environment-quoting-and-matching-mcp-tools) in the scripts and your copy of the hook, because a hook in settings doesn't get them:

* **`CLAUDE_PLUGIN_ROOT`**: use the new folder's path
* **`CLAUDE_PLUGIN_OPTION_<KEY>`, or `${user_config.<key>}` in the hook**: use that option's value, unless it is a secret. For a secret option, take each argument that contains it out of the hook, and have the script read the secret from the file that you moved it to.

**6. Replace the plugin's data folder**

In the hook, take out each argument that contains `${CLAUDE_PLUGIN_DATA}`. Have the script create a folder in `$HOME` and use it in place of the variable or that argument. Don't let the hook's decision rest on files in that folder, because users can change them.

**7. Check how the managed settings combine**

Choose the managed settings file or Claude Code MDM policy for the hook, and confirm in [Enforce hooks in SSH sessions](#enforce-hooks-in-ssh-sessions) that Claude Code applies it.

Don't define the hook in [server-managed settings](/docs/en/server-managed-settings), because they also apply on computers that lack its scripts.

**8. Add the hook to managed settings**

Add the hook to your chosen managed settings file or policy on the machine, and make sure that everyone the hook applies to can read the file.

The following example is for a Linux machine that had no managed settings before, so it also sets [`parentSettingsBehavior`](#enforce-hooks-in-ssh-sessions):

```json /etc/claude-code/managed-settings.json
{
  "parentSettingsBehavior": "merge",
  "hooks": {
    "PreToolUse": [
      {
        "matcher": "Bash",
        "hooks": [
          {
            "type": "command",
            "command": "/opt/claude-hooks/scripts/guard.sh"
          }
        ]
      }
    ]
  }
}
```

If the machine already has managed settings, merge only the `hooks` block into them.

**9. Add a test word to your script's message**

To tell the new hook from the plugin's, add a word to the message that the copied script blocks with.

**10. Test the hook**

Start a new SSH session in Claude Desktop as a user that the hook applies to, and try a harmless action that the hook should block. The test passes if the action is blocked with your word in the message. Then take the word out of the script.

If the test fails, recheck the variables, the programs, and the folder's permissions, or see [Hook not firing](/docs/en/hooks-guide#hook-not-firing).

**11. Block the action when the hook fails**

To block the action when the hook itself fails, add `"onFailure": "block"` beside `"command"`, and [test the setting](/docs/en/hooks#block-the-action-when-a-hook-fails).

If you later start to deliver server-managed settings or a Claude Code MDM policy, go through the **Check how the managed settings combine** step and test the hook again.
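
To rehearse these steps, you can stage a stand-in for `guard.sh`. This is a sketch, not any plugin's script. The blocked host `prod.example.com` and the test word `PINEAPPLE` are hypothetical. It assumes that the hook receives JSON on standard input and that exit code 2 blocks the action, so confirm both in the [hooks reference](/docs/en/hooks).

```shell
# Stage a hypothetical guard.sh in a temporary folder.
staging=$(mktemp -d)
cat > "$staging/guard.sh" <<'EOF'
#!/bin/sh
# Assumption: the hook's input arrives as JSON on standard input.
input=$(/bin/cat)   # full path, outside users' folders

# Match the raw text for a hypothetical host. A real script would parse the JSON.
case $input in
  *prod.example.com*)
    echo "Blocked by the managed hook (PINEAPPLE)" >&2
    exit 2   # assumption: exit code 2 blocks the action
    ;;
esac
exit 0
EOF
chmod 755 "$staging/guard.sh"
```

To install it so that only an administrator can change it, you could run `sudo install -d -o root -g root -m 755 /opt/claude-hooks/scripts`, then `sudo install -o root -g root -m 755 "$staging/guard.sh" /opt/claude-hooks/scripts/guard.sh`. Asking Claude to run `echo prod.example.com` is then a harmless action to test with.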

## Let users create a machine from a command

To let users create a remote machine with your command-line tool and connect to it from Claude Desktop, add an [`sshHostCommands`](/docs/en/settings-reference#sshhostcommands) entry.

For an entry named `Dev box`, users see **Create Dev box** under **SSH** or **Other machines** in the [environment selector](/docs/en/desktop#start-a-session). When a user selects **Create Dev box**, Desktop runs your command on the user's computer, saves an SSH connection to the host that the command prints, and connects. The item doesn't appear while [local sessions](#turn-off-local-sessions) are off, and it needs the version and account that the [settings reference](/docs/en/settings-reference#sshhostcommands) lists.

> [!WARNING]
>
> Desktop doesn't stop or delete machines. Each machine keeps running, and can keep costing money, until someone deletes it with your tool. A machine also remains if your command made it and Desktop didn't save its host.

### Write a command that creates a remote machine

To let users create a remote machine from Claude Desktop, set `command` in an `sshHostCommands` entry to the program and arguments that create the machine and [print its host](#output-that-desktop-reads-from-a-command).

How you name the program depends on the platform:

| To use | macOS and Linux | Windows |
| - | - | - |
| A program | A name on the `PATH` that the user's login shell exports, or an absolute path | The absolute path of an `.exe`, `.cmd`, or `.bat` file, from the drive letter. In JSON, write each backslash twice, or write `/`. |
| Shell syntax, such as pipes, variables, or quoted arguments | Put it in an executable script with a shebang (`#!`) line, and set `command` to its absolute path | Put it in a `.cmd` or `.bat` file, which Desktop runs through `cmd.exe` |

Write the command to fit Desktop's limits on path quoting, terminal input, and run time:

* **A path with a space**: put the path in single quotes. Quotes, single or double, require Claude Desktop v4.16336.0 or later, and work only around the program's path.
* **No terminal**: Desktop starts the program without a terminal or input. If the program needs users to sign in, have them sign in from a terminal first.
* **Time limit**: Desktop stops the program after 10 minutes

To try an entry before you distribute it, add it to `~/.claude/settings.json` on your computer (`%USERPROFILE%\.claude\settings.json` on Windows).

The following example, for macOS and Linux, adds an `sshHostCommands` entry named `Dev box`. The command `acme-dev create` stands for your tool, and `~/project` is the folder that Desktop selects on each machine that the command makes:

```json ~/.claude/settings.json
{
  "sshHostCommands": [
    {
      "id": "devbox",
      "name": "Dev box",
      "command": "acme-dev create",
      "startDirectory": "~/project"
    }
  ]
}
```

#### Output that Claude Desktop reads from an `sshHostCommands` command

The command in your `sshHostCommands` entry must exit with code 0 and print the host to connect to, and nothing else, on standard output. Use one of these formats:

* **One line**: `host` or `user@host`, written like the `ssh_host` parameter in [an SSH link](#share-links-that-open-an-ssh-session)
* **One JSON object**: a required `sshHost` and an optional numeric `sshPort`, such as `{"sshHost": "dev@devbox-1234.example.com", "sshPort": 2222}`. Add `startDirectory` to override the `startDirectory` in your `sshHostCommands` entry.
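
If your tool prints progress messages or uses its own output format, a wrapper script can translate. This minimal sketch assumes a hypothetical tool that prints progress lines followed by a final JSON line with `user`, `hostname`, and optionally `port` fields. The wrapper sends the progress lines to standard error and prints only the JSON object format on standard output.

```python
#!/usr/bin/env python3
import json
import subprocess
import sys


def host_output(tool_stdout: str) -> str:
    """Convert the tool's output into the JSON object format."""
    *progress, last = tool_stdout.strip().splitlines()
    for line in progress:
        print(line, file=sys.stderr)  # keep standard output clean

    # Assumption: these field names belong to the hypothetical tool.
    machine = json.loads(last)
    reply = {"sshHost": f"{machine['user']}@{machine['hostname']}"}
    if "port" in machine:
        reply["sshPort"] = int(machine["port"])  # must be a number
    return json.dumps(reply)


def main(argv: list) -> int:
    """Run the tool named by argv and return this script's exit code."""
    result = subprocess.run(argv, stdout=subprocess.PIPE, text=True)
    if result.returncode != 0:
        sys.stderr.write(result.stdout)
        return 1
    print(host_output(result.stdout))
    return 0


if __name__ == "__main__" and len(sys.argv) > 1:
    sys.exit(main(sys.argv[1:]))
```

For example, if you save the script as an executable at the hypothetical path `/usr/local/bin/devbox-host`, you could set `command` to `/usr/local/bin/devbox-host acme-dev create`.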

### Host keys and reused host names

Keep host key checking on for the hosts that your `sshHostCommands` command creates, and keep a `known_hosts` file for them. If `StrictHostKeyChecking` is `no` or `accept-new` and no file records the key, there is no earlier key to compare against. When your tool then reuses a host name, users can connect to a different machine without a warning.
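
One way to review these settings is to read the effective configuration that OpenSSH reports for a host with `ssh -G <host>`. This sketch flags a configuration that turns checking off or discards host keys. It assumes an OpenSSH client, and the function names and messages are hypothetical.

```python
import subprocess
import sys


def parse_ssh_g(output: str) -> dict:
    """Parse `ssh -G` output, which has one `keyword value` pair per line."""
    options = {}
    for line in output.splitlines():
        key, _, value = line.partition(" ")
        options.setdefault(key.lower(), value.strip())
    return options


def host_key_problems(options: dict) -> list:
    """Hypothetical check that returns a list of problems."""
    problems = []
    # Accept every spelling of "off", since `ssh -G` can report `no` as `false`.
    if options.get("stricthostkeychecking") in {"no", "off", "false"}:
        problems.append("host key checking is off")
    files = options.get("userknownhostsfile", "").split()
    if all(path in {"/dev/null", "none"} for path in files):
        problems.append("no known_hosts file records keys")
    return problems


if __name__ == "__main__" and len(sys.argv) > 1:
    result = subprocess.run(
        ["ssh", "-G", sys.argv[1]], capture_output=True, text=True, check=True
    )
    for problem in host_key_problems(parse_ssh_g(result.stdout)):
        print(problem)
```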

> [!WARNING]
>
> Claude Desktop can connect on its own, with nobody at the computer, to a machine that a command made. If your tool gives an old host name to a new machine, a message that a user sent while the host was unreachable can go to that new machine. Have users [stop using a machine](#stop-using-a-machine) before your tool deletes it.

### Stop using a machine

Before you delete a machine that an [`sshHostCommands`](/docs/en/settings-reference#sshhostcommands) entry created, have users follow these steps to stop Claude Desktop from connecting to it automatically:

**1. Archive the machine's sessions**

In the sidebar, [archive each session](/docs/en/desktop#archive-a-session) whose [details panel](/docs/en/desktop#see-session-details) shows the machine's host. Leave those sessions archived.

**2. Replace the machine or remove its sshHostCommands entry**

If this is the newest machine that the `sshHostCommands` entry created, Desktop keeps it as that entry's SSH connection, so do one of the following:

* Create another machine
* Remove the `sshHostCommands` entry. If an administrator deployed it, ask that administrator to remove it.

**3. Delete remaining connections to the machine**

Delete any remaining SSH connection to the machine in Desktop, or remove the connection's [`sshConfigs`](/docs/en/settings-reference#sshconfigs) entry.

**4. Restart Desktop**

Quit and reopen Desktop, which closes its connection to the machine.

Removing an `sshHostCommands` entry or changing its `id` doesn't remove the sessions on its machines, so Desktop can still connect to those machines. Each user still has to archive their own sessions.
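
If the entry is in a user's own `~/.claude/settings.json`, a short script can remove it without changing other settings. This sketch matches the entry by its `id` and assumes the file is plain JSON. The function names are hypothetical, and the script doesn't archive sessions or delete machines.

```python
import json
import sys
from pathlib import Path


def without_host_command(settings: dict, entry_id: str) -> dict:
    """Hypothetical helper that returns a copy without the matching entry."""
    updated = dict(settings)
    entries = updated.pop("sshHostCommands", [])
    kept = [entry for entry in entries if entry.get("id") != entry_id]
    if kept:
        updated["sshHostCommands"] = kept  # omit the key if nothing is left
    return updated


def update_file(path: Path, entry_id: str) -> None:
    """Rewrite the settings file without the entry."""
    settings = json.loads(path.read_text(encoding="utf-8"))
    text = json.dumps(without_host_command(settings, entry_id), indent=2)
    path.write_text(text + "\n", encoding="utf-8")


if __name__ == "__main__" and len(sys.argv) > 1:
    update_file(Path.home() / ".claude" / "settings.json", sys.argv[1])
```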

### Deploy `sshHostCommands` to your team

To deploy [`sshHostCommands`](/docs/en/settings-reference#sshhostcommands) to your team, set the key in Claude Code's mobile device management (MDM) policy or managed settings file [on each computer](#where-the-settings-go). Claude Desktop ignores the key in server-managed settings.

Before you deploy, set the path of the program that your `sshHostCommands` entry runs and check these settings keys:

* **Program path**: use the program's full path in the entry's `command` field. Deploy one entry to Windows computers and another to macOS and Linux computers.
* **`sshHostAllowlist`**: if you set this key, add a pattern that matches the hostname of every machine that your entry's command creates. To find that hostname, run `ssh -G <host>` on a user's computer, where `<host>` is a host that your command prints, and read the `hostname` line. For Claude Desktop versions earlier than v18.35363.0, also add a pattern that matches the host that your command prints, without `user@`.
* **[`strictPluginOnlyCustomization`](/docs/en/settings-reference#strictpluginonlycustomization)**: to allow only your entries and turn off the entries that users add themselves, set this key to `["hooks"]`, or add `"hooks"` to the array if you already set the key. This setting can also stop Claude Code hooks from user, project, and local settings, [depending on your other managed sources](/docs/en/managed-settings#how-claude-code-combines-managed-sources).
* **`disableAllHooks`**: disabling hooks with this key also turns off your `sshHostCommands` entries
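
The allowlist and `strictPluginOnlyCustomization` checks can be sketched in code. The first function lists the names that your `sshHostAllowlist` patterns need to match for one printed host. The second adds `"hooks"` to the array without dropping existing values, and assumes any existing value is an array. Both function names are hypothetical.

```python
import subprocess
import sys


def names_to_allow(printed_host: str, ssh_g_output: str) -> list:
    """Hypothetical helper that returns the names the allowlist must match."""
    names = []
    for line in ssh_g_output.splitlines():
        key, _, value = line.partition(" ")
        if key == "hostname":
            names.append(value.strip())
    # Older Desktop versions also check the printed host, without `user@`.
    bare_host = printed_host.rpartition("@")[2]
    if bare_host not in names:
        names.append(bare_host)
    return names


def lock_hooks(settings: dict) -> dict:
    """Hypothetical helper that returns a copy with "hooks" in the array."""
    current = settings.get("strictPluginOnlyCustomization", [])
    if not isinstance(current, list):
        raise ValueError("expected an array, review this value by hand")
    merged = list(current) if "hooks" in current else [*current, "hooks"]
    return {**settings, "strictPluginOnlyCustomization": merged}


if __name__ == "__main__" and len(sys.argv) > 1:
    host = sys.argv[1]
    result = subprocess.run(
        ["ssh", "-G", host], capture_output=True, text=True, check=True
    )
    print("\n".join(names_to_allow(host, result.stdout)))
```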

After you deploy, [check the environment selector](#check-that-your-settings-applied) on a test computer. You see one of these results under **SSH** or **Other machines**:

* **An item named after your entry, such as Create Dev box**: users can select it to create a machine and connect
* **A gray item**: hover over it to see the reason
* **No item**: check [where you put the key](#where-the-settings-go), that [local sessions are on](#turn-off-local-sessions), and that `sshHostAllowlist` isn't empty. Also check that the test computer meets the version and account requirements listed for [`sshHostCommands`](/docs/en/settings-reference#sshhostcommands) in the settings reference.
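
Some of these causes are visible in the settings themselves. This sketch reads a managed settings file and lists the keys that can keep an entry from working. It assumes that `disableDesktopLocalSessions` and `disableAllHooks` are JSON booleans and that all keys are in one file. It can't check where you deployed the file, the Desktop version, or the account. The function name and messages are hypothetical.

```python
import json
import sys
from pathlib import Path


def likely_blockers(settings: dict) -> list:
    """Hypothetical check that returns settings worth a closer look."""
    blockers = []
    if not settings.get("sshHostCommands"):
        blockers.append("sshHostCommands is missing or empty")
    # Assumption: these two keys are booleans.
    if settings.get("disableDesktopLocalSessions") is True:
        blockers.append("local sessions are off")
    if settings.get("disableAllHooks") is True:
        blockers.append("disableAllHooks turns off entries")
    # Flag only an empty array, not a missing key.
    if settings.get("sshHostAllowlist") == []:
        blockers.append("sshHostAllowlist is empty")
    return blockers


if __name__ == "__main__" and len(sys.argv) > 1:
    data = json.loads(Path(sys.argv[1]).read_text(encoding="utf-8"))
    for blocker in likely_blockers(data):
        print(blocker)
```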

## Share links that open an SSH session

To open Claude Desktop's page for starting a new session on an SSH host, set `ssh_host` to that host in a `claude://code/new` link. SSH links require Claude Desktop v2.110.0 or later.

The following link names the host `build.example.com`, port 2222, and the folder `/srv/payments`, and prefills a prompt:

```text
claude://code/new?ssh_host=build.example.com&ssh_port=2222&ssh_folder=/srv/payments&q=Investigate%20the%20failed%20deploy
```

An SSH link takes these parameters, of which only `ssh_host` is required:

| Parameter | Value |
| - | - |
| `ssh_host` | `host` or `user@host`, written as in the **SSH host** field. In a link for several users, omit the username so each user logs in under their own account. An alias from `~/.ssh/config` works only for users who have that entry. |
| `ssh_port` | A port number from 1 to 65535 |
| `ssh_folder` | A folder on the remote machine. Start it with `/` or `~/`, or use `~`. |
| `q` | URL-encoded text for the prompt box |
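
If you generate links from an alert or a dashboard, building them in code keeps the values encoded correctly. This minimal sketch checks the port and folder rules in the table and encodes spaces as `%20`. The `ssh_link` function is hypothetical.

```python
from typing import Optional
from urllib.parse import quote, urlencode


def ssh_link(
    host: str,
    port: Optional[int] = None,
    folder: Optional[str] = None,
    prompt: Optional[str] = None,
) -> str:
    """Hypothetical helper that builds a claude://code/new SSH link."""
    params = {"ssh_host": host}
    if port is not None:
        if not 1 <= port <= 65535:
            raise ValueError("port must be from 1 to 65535")
        params["ssh_port"] = str(port)
    if folder is not None:
        if folder != "~" and not folder.startswith(("/", "~/")):
            raise ValueError("folder must start with / or ~/, or be ~")
        params["ssh_folder"] = folder
    if prompt is not None:
        params["q"] = prompt
    # quote encodes spaces as %20, and safe leaves / and @ readable.
    return "claude://code/new?" + urlencode(params, quote_via=quote, safe="/@")


link = ssh_link(
    "build.example.com", 2222, "/srv/payments", "Investigate the failed deploy"
)
print(link)
```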

Anyone can write a link, so Desktop limits what a link does:

* **Confirmation**: Desktop asks the user to confirm before it selects the connection
* **The prompt**: Desktop fills in the prompt box, replacing any text that the user hasn't sent, but doesn't send the prompt
* **Special characters in the prompt**: Desktop treats a leading `!` and an `@` file mention in a link's prompt as plain text. A leading `/` can still make the prompt a command, which runs only if the user sends it.
* **SSH host allowlist**: a link doesn't bypass the [`sshHostAllowlist`](#restrict-which-ssh-hosts-users-can-connect-to) key, which Desktop checks when it connects

Tell users who open your links to check the host and folder before they confirm, and to check the prompt and the selected environment before they send.
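
URL encoding can make a link hard to read. This sketch decodes a link into the values worth reviewing before you share it, and flags a prompt that starts with `/`. It uses standard URL parsing, which might differ from Desktop's in edge cases such as repeated parameters. The function name and result fields are hypothetical.

```python
from urllib.parse import parse_qs, urlsplit


def describe_ssh_link(link: str) -> dict:
    """Hypothetical helper that decodes an SSH link for review."""
    parts = urlsplit(link)
    if (parts.scheme, parts.netloc, parts.path) != ("claude", "code", "/new"):
        raise ValueError("not a claude://code/new link")
    # Keep the first value of each parameter.
    params = {key: values[0] for key, values in parse_qs(parts.query).items()}
    if "ssh_host" not in params:
        raise ValueError("ssh_host is required")
    prompt = params.get("q", "")
    return {
        "host": params["ssh_host"],
        "port": params.get("ssh_port"),
        "folder": params.get("ssh_folder"),
        "prompt": prompt,
        "may_be_command": prompt.startswith("/"),
    }


print(describe_ssh_link("claude://code/new?ssh_host=build.example.com&q=Hello%20there"))
```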

## Related resources

* [SSH sessions in Claude Desktop](/docs/en/desktop-ssh)
* [Troubleshoot SSH sessions](/docs/en/desktop-ssh-troubleshooting)
* [Managed settings](/docs/en/managed-settings)