# Troubleshoot SSH sessions in Claude Desktop
Source: https://code.claude.com/docs/en/desktop-ssh-troubleshooting

Fix SSH connections that fail and SSH sessions that stop in Claude Desktop. Find the message that Desktop shows, then follow the steps for it.

If an [SSH session](/docs/en/desktop-ssh) in Claude Desktop fails to connect or stops, follow any instructions that you see in the message. If you see no instructions, or the message appears again, [look up what it means](#find-your-message).

> [!NOTE]
>
> If you see `Blocked by policy` or a message about your organization's settings, send your organization's administrator the message and a link to [SSH for administrators](/docs/en/desktop-ssh-admin).
>
> If your organization runs Desktop on a third-party provider, such as Amazon Bedrock, some causes and steps differ, so also see the [third-party SSH guide](https://claude.com/docs/third-party/claude-desktop/ssh-remote-sessions).

## Find your message

To find your message's section, search this page for the error's title or the short reason after `Connection failed:`. If your message names a host, replace that name with `<host>` in your search.

If no section matches, start with one of the following:

* **An error titled `Couldn’t connect to <host>`**: if the error mentions a host key, see [Changed or untrusted host key](#changed-or-untrusted-host-key). Otherwise, [try the connection in a terminal](#try-an-ssh-connection-in-a-terminal).
* **`Connection failed:` with a short reason, or only `Connection failed`**: [try the connection in a terminal](#try-an-ssh-connection-in-a-terminal)
* **A session stopped**: see [Stopped sessions](#stopped-sessions)

## Connection failures

To read the full error after a connection fails, select **View details** on the error card, or open **Technical details** under the **Test connection** button.

### No answer from the remote machine, or an unknown host name

These messages mean that your computer couldn't open an SSH connection to the remote machine:

* `Host did not respond`, or `<host> didn’t respond in time`
* `Host unreachable`, or `Couldn’t reach <host>`
* `Host name not found`, or `Couldn’t find <host>`
* `Connection refused`, or `The connection to <host> was refused`
* `Connection timed out`, `Network error`, `SSH handshake failed`, or `Host closed the connection`

If the machine takes more than 30 seconds to respond, or you reach it through a [jump host or a `ProxyCommand`](/docs/en/desktop-ssh#use-your-ssh-configuration), see [Timeouts and jump host failures](#timeout-through-a-jump-host). Otherwise, or if you still see the message, [try the connection in a terminal](#try-an-ssh-connection-in-a-terminal).

### Try an SSH connection in a terminal

To see whether a connection also fails outside Claude Desktop, run `ssh` in a terminal on your computer. On Windows, use PowerShell, because Desktop doesn't use the `ssh` in Git Bash or WSL.

If you see an `ssh` command under **View details** in the error, run that command.

Otherwise, build the command from the connection's settings:

**1. Open the connection's settings**

Open the [environment selector](/docs/en/desktop#start-a-session), hover over the connection under **SSH** or **Other machines**, and click the gear icon. If you see **Edit connection…**, select it.

**2. Run ssh with your values**

Run `ssh -v`. Pass the **SSH key (optional)** value after `-i` and the **SSH port** value after `-p`, and put the **SSH host** value last, as in this example:

```bash theme={null}
ssh -v -i ~/.ssh/id_ed25519 -p 2222 devbox
```

If the key or port field is empty, omit `-i` or `-p`.
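
On macOS or Linux, a minimal sketch of this rule builds the option list only from the fields that have a value. The function name `try_connection` is hypothetical and not part of Desktop or OpenSSH.

```bash
# Hypothetical helper: run `ssh -v` with the values from the connection's settings.
# Usage: try_connection <SSH host> [SSH key] [SSH port]
try_connection() {
  host=$1
  key=${2:-}
  port=${3:-}

  # Reuse the positional parameters as the option list.
  set -- -v
  if [ -n "$key" ]; then set -- "$@" -i "$key"; fi
  if [ -n "$port" ]; then set -- "$@" -p "$port"; fi

  # The host goes last, after all options.
  ssh "$@" "$host"
}
```

For example, `try_connection devbox "" 2222` runs `ssh -v -p 2222 devbox`.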

The `ssh` command has one of the following results:

* **`ssh` connects**: check whether you use one of the [SSH setups that work in a terminal but not in Claude Desktop](#connections-that-work-in-a-terminal-only)
* **`ssh` asks or warns about the host key**: [check the host key](#check-the-host-key-from-a-terminal) before you answer
* **`ssh` isn't found in PowerShell**: follow the step that installs Microsoft's OpenSSH client under [`ProxyJump`, Kerberos, and host key check messages on Windows](#proxyjump-certificates-and-kerberos-on-windows)
* **`ssh` fails too**: send the output to the remote machine's administrator or your network administrator

### Refused login

These messages mean that the remote machine refused your login:

* **`SSH key not accepted`, or `Check your username and SSH key for <host>`**: in the [connection's settings](#open-the-connections-settings), set **SSH host** to the `user@hostname` or `~/.ssh/config` name that you type after `ssh`. Set **SSH key (optional)** to any key file that you pass with `-i`.
* **`Password or code not accepted`, or `Sign in to <host> again`**: sign in again

If the machine still refuses the login, send its administrator your username, the [`ssh -v`](#try-an-ssh-connection-in-a-terminal) output, and the fingerprint of any key that you sign in with. To print the fingerprint, run `ssh-keygen -l -f ~/.ssh/id_ed25519.pub` in a terminal on your computer, replacing `~/.ssh/id_ed25519.pub` with your own key file.
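
A minimal sketch for macOS or Linux collects all three items in one report, assuming that you sign in with a key. The name `login_report` is hypothetical. `ssh -G` prints the configuration that `ssh` would use for a host without connecting to it.

```bash
# Hypothetical helper: print the username, key fingerprint, and `ssh -v` output.
# Usage: login_report <SSH host> <public key file> [extra ssh options]
login_report() {
  host=$1
  pubkey=$2
  shift 2

  echo "== username =="
  ssh -G "$@" "$host" | awk '$1 == "user" { print $2 }'

  echo "== key fingerprint =="
  ssh-keygen -l -f "$pubkey"

  echo "== ssh -v =="
  # -v writes to stderr, so merge it into stdout.
  # BatchMode turns off password prompts (assumes key-based sign-in).
  ssh -v -o BatchMode=yes "$@" "$host" exit 2>&1
}
```

For example, run `login_report devbox ~/.ssh/id_ed25519.pub -p 2222 > report.txt`, and read the file before you send it.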

### Timeouts and jump host failures

If you see `Proxy or jump host didn’t connect` or `Check the proxy or jump host for <host>`, select **View details** to read the jump host's or `ProxyCommand`'s output. If the output doesn't show the cause, [try the connection in a terminal](#try-an-ssh-connection-in-a-terminal).

If Desktop shows `Change how you reach <host>’s jump host`, or a jump host that you reach through a `ProxyCommand` asks for a password or code, replace or rewrite `ProxyCommand` in your computer's `~/.ssh/config`:

* **Switch to `ProxyJump`**: replace the `ProxyCommand` line with `ProxyJump <jump host>`
* **Keep `ProxyCommand`**: write the command as `ssh -W %h:%p <jump host>`, using `ssh` and not its absolute path. Move any other option, such as `-i` or `-o`, into the jump host's own `Host` entry.
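
The following sketch shows the second option. The host names, the `bastion` alias, and the key file are placeholder assumptions, so replace them with your own:

```text
# Before (placeholder values):
#   ProxyCommand /usr/bin/ssh -i ~/.ssh/bastion_key -W %h:%p bastion.example.com

# After: plain `ssh`, with only -W and the jump host's name.
Host devbox
  HostName devbox.internal.example.com
  ProxyCommand ssh -W %h:%p bastion

# The -i option moves into the jump host's own entry as IdentityFile.
Host bastion
  HostName bastion.example.com
  IdentityFile ~/.ssh/bastion_key
```

For the first option, replace the `ProxyCommand` line with `ProxyJump bastion` and keep the `Host bastion` entry.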

If a connection times out, for example with `Connecting to <host> timed out`, increase `ConnectTimeout`:

**1. Choose a value for ConnectTimeout**

Jump host, `ProxyCommand`, and slow connections need these `ConnectTimeout` values:

* **You connect through a jump host or a `ProxyCommand`**: more than 90 seconds. Add any time that the jump host waits for you, such as for an approval on your phone.
* **The remote machine takes more than 30 seconds to respond**: more than its response time, because Desktop's default `ssh` timeout is 30 seconds

**2. Set ConnectTimeout**

In `~/.ssh/config` on your computer, set `ConnectTimeout` in the remote machine's `Host` entry. If you entered `user@hostname` in the **SSH host** field, name the entry `Host hostname`. Keep the entry above any `Host *` entry that sets `ConnectTimeout`, because `ssh` uses the first value that it finds for a host.

This example uses a jump host and a 120-second timeout:

```text theme={null}
Host devbox
  HostName devbox.internal.example.com
  User alice
  ProxyJump bastion.example.com
  ConnectTimeout 120
```

**3. Restart Desktop**

Quit and reopen Desktop.

If the remote machine itself waits at login for an approval on your phone, you have at most 75 seconds to approve, however high you set `ConnectTimeout`.
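
Because an earlier `Host *` entry can override your value, it can help to check the value that `ssh` actually picks. This minimal sketch reads it from `ssh -G`, which prints the final configuration without connecting. The name `check_connect_timeout` is hypothetical.

```bash
# Hypothetical helper: check that the effective ConnectTimeout exceeds a minimum.
# Usage: check_connect_timeout <SSH host> <minimum seconds>
check_connect_timeout() {
  value=$(ssh -G "$1" | awk '$1 == "connecttimeout" { print $2 }')

  # A missing or non-numeric value, such as "none", means that no timeout is set.
  case $value in
    '' | *[!0-9]*)
      echo "ConnectTimeout is not set for $1"
      return 1
      ;;
  esac

  if [ "$value" -gt "$2" ]; then
    echo "ConnectTimeout is $value seconds"
  else
    echo "ConnectTimeout is $value seconds; use more than $2"
    return 1
  fi
}
```

For example, if a jump host waits up to 20 seconds for your approval, run `check_connect_timeout devbox 110`, which adds those 20 seconds to the 90-second minimum.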

### Changed or untrusted host key

These messages mean that Claude Desktop refused the [host key](/docs/en/desktop-ssh#check-a-remote-machines-host-key) that a machine presented:

* `Host key changed or not trusted` or `Host key changed`
* `<host>’s host key is not trusted` or `<host>’s host key has changed`
* `SSH host key verification failed` or `Host denied (verification failed)`

> [!WARNING]
>
> A machine that was rebuilt or reinstalled presents a new key, and so does something that intercepts the connection. If you've connected before and nothing changed on the machine, don't connect.

Check the key before you connect again:

* **Desktop shows a Review new key button**: select it, and [compare](/docs/en/desktop-ssh#check-a-remote-machines-host-key) the fingerprint that Desktop shows with the machine's own. If they match, select **Trust new key**, which replaces every key saved for that host. Otherwise, select **Cancel** and don't connect. If someone else manages the machine, tell them which fingerprint Desktop showed you.
* **Desktop names a command or a setting**: do what Desktop says, but trust a key only if its fingerprint [matches the machine's own](/docs/en/desktop-ssh#check-a-remote-machines-host-key)
* **Desktop shows no button, command, or setting, shows `Couldn’t show the new key`, or refuses the key again**: [check the key from a terminal](#check-the-host-key-from-a-terminal)
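
A minimal sketch of the comparison runs on the machine itself, through a channel that you already trust, such as its console. It assumes an OpenSSH server that keeps its public host keys in `/etc/ssh` and a fingerprint in `SHA256:` form. The name `host_key_matches` is hypothetical.

```bash
# Hypothetical helper: compare a fingerprint with this machine's own host keys.
# Usage: host_key_matches <SHA256:fingerprint> [key directory]
host_key_matches() {
  shown=$1
  dir=${2:-/etc/ssh} # Assumption: the default OpenSSH key directory.

  for pub in "$dir"/ssh_host_*_key.pub; do
    [ -e "$pub" ] || continue
    # The second field of `ssh-keygen -l` output is the fingerprint.
    if [ "$(ssh-keygen -l -f "$pub" | awk '{ print $2 }')" = "$shown" ]; then
      echo "match: $pub"
      return 0
    fi
  done

  echo "no match: don't connect"
  return 1
}
```

An exact string comparison avoids the mistake of checking only the first and last few characters by eye.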

#### Check the host key from a terminal

To see what `ssh` says about the host key, [connect in a terminal](#try-an-ssh-connection-in-a-terminal) on your computer. Read which machine `ssh` names in its message, because the key can belong to a jump host between your computer and the remote machine.

The following are some ways that `ssh` responds to the host key:

| What `ssh` does | What to do |
| - | - |
| Asks whether to continue connecting | [Compare](/docs/en/desktop-ssh#check-a-remote-machines-host-key) the fingerprint that `ssh` shows with that machine's own. Answer `yes` only if they match. If they differ, or you can't check, don't connect. |
| Warns that the host key has changed | [Compare](/docs/en/desktop-ssh#check-a-remote-machines-host-key) the warning's fingerprint with that machine's own. If they differ, or you can't check, don't connect. Only if they match, find `Offending <type> key in <file>:<line>` in the warning, open that file in a text editor, and delete that line. Then run `ssh` again. |
| Refuses an unknown host key, without asking | Get that machine's `known_hosts` line from whoever manages it, not over the connection that you're checking. Add the line to your `known_hosts` file, with the name from `ssh`'s message as the line's hostname, and run `ssh` again. |
| Logs in, or asks for a password, without a question about the key | Don't enter a password. [Check the keys that `ssh` already trusts](#check-the-keys-that-ssh-already-trusts). |

Once `ssh` accepts a key that you checked, try again in Claude Desktop. If Desktop refuses the key again, [get Desktop's logs](#get-claude-desktops-logs).
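
If the fingerprints match and you need to delete the `Offending <type> key in <file>:<line>` entry, this minimal sketch for macOS or Linux does the same edit as a text editor and keeps a backup. The name `delete_known_hosts_line` and the `.bak` suffix are assumptions.

```bash
# Hypothetical helper: delete one line from a known_hosts file.
# Use it only after the new fingerprint matches the machine's own.
# Usage: delete_known_hosts_line <file> <line>
delete_known_hosts_line() {
  file=$1
  line=$2

  # Accept only a positive line number, so that sed can't fail and empty the file.
  case $line in
    '' | 0* | *[!0-9]*)
      echo "not a line number: $line" >&2
      return 1
      ;;
  esac

  # Keep a backup, then rewrite the file without that line.
  cp "$file" "$file.bak" || return 1
  sed "${line}d" "$file.bak" > "$file"
}
```

For a warning that names line 5 of your `known_hosts` file, run `delete_known_hosts_line ~/.ssh/known_hosts 5`.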

#### Check the keys that `ssh` already trusts

Rerun the same `ssh` command with `-v -S none` added, and don't enter a password. In its output, a `Server host key:` line shows a fingerprint, and the next `Host '<name>' is known` line names the machine that it belongs to. [Compare](/docs/en/desktop-ssh#check-a-remote-machines-host-key) each fingerprint that you find with that machine's own.

* **A jump host has no `Server host key:` line**: run `ssh -v -S none <jump host>` too, and compare that fingerprint in the same way.
* **A fingerprint doesn't match, or you can't check it**: don't connect again. Remove the saved key: under `Host '<name>' is known`, the line `Found key in <file>:<line>` names the file that contains it. Run `ssh-keygen -R "<name>" -f <file>`. If you keep host keys in more than one file, remove the key from each. If you can't change a file, tell whoever manages your computer.
* **Every fingerprint matches**: retry in Desktop. If Desktop refuses the key again, [get Desktop's logs](#get-claude-desktops-logs).
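
The verbose output is long, so a filter can help. This minimal sketch pairs each `Server host key:` fingerprint with the next `Host '<name>' is known` line and its `Found key in` location. It assumes that those lines appear in that order for each machine. The name `list_trusted_keys` is hypothetical.

```bash
# Hypothetical filter: print "<name> <fingerprint> <file>:<line>" for each machine.
# Reads `ssh -v` output on stdin.
list_trusted_keys() {
  # Drop carriage returns so that they don't end up in the printed fields.
  tr -d '\r' | awk -v q="'" '
    /Server host key:/ { fp = $NF }
    /Host .* is known/ { split($0, part, q); name = part[2] }
    /Found key in / && name != "" {
      loc = $0
      sub(/.*Found key in /, "", loc)
      print name, fp, loc
      name = ""
    }
  '
}
```

For example, run `ssh -v -S none -o BatchMode=yes devbox exit 2>&1 | list_trusted_keys`. A jump host can still ask for a password, so don't enter one.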

### Old encryption methods and `Incompatible SSH server`

These messages mean that the SSH server or your key needs a different encryption method:

* A warning that Claude may stop connecting to a host
* `Incompatible SSH server`, or `Ask <host>’s admin to update its SSH server`
* `DSA keys not supported`, or `Add a newer SSH key on <host>`

To see which method to change, select **Details** in the warning or **View details** in the error. Make the matching change, then quit and reopen Claude Desktop:

* **`SSH key exchange`, or `no matching key exchange`**: [add a key exchange method to the server](#add-a-key-exchange-method-to-an-ssh-server)
* **`SSH key type ssh-dss (DSA)`, or an error about DSA keys**: if `ssh-add -l` lists your DSA key, add an ECDSA key. Otherwise, follow the steps under **Details** or **View details**. Leave the DSA key where it is, including in your SSH agent, which may have your only copy.

  To add the ECDSA key, follow these steps. On Windows, use PowerShell.

  1. To create a key, run `ssh-keygen -t ecdsa -b 384` and accept the default file name. If it asks whether to overwrite a file, enter `n`, and use your existing `id_ecdsa` key for the next steps.
  2. To load the key into the SSH agent, run `ssh-add`.
  3. To add the key to each Linux or macOS server that you reach with the DSA key, run this command. Replace `<host>` with the connection's **SSH host** value. If the connection has an **SSH port** value, add `-p <port>` before the host. On a Windows server, add the line in `id_ecdsa.pub` to the account's `authorized_keys` file instead.

     ```powershell theme={null}
     cat ~/.ssh/id_ecdsa.pub | ssh -o PubkeyAcceptedKeyTypes=+ssh-dss <host> "(echo; cat) >> .ssh/authorized_keys"
     ```
  4. To check the new key, run `ssh <host>`, with the same `-p <port>` if you used it in step 3. If you're signed in without entering your account's password, the key works.
* **`no matching` followed by `host key`, `cipher`, or `MAC`**: ask the server's administrator to update its SSH server
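
To see whether the DSA steps apply to you on macOS or Linux, this minimal sketch checks the `ssh-add -l` output, assuming that each line ends with the key type in parentheses. The name `agent_has_dsa_key` is hypothetical.

```bash
# Hypothetical helper: succeed if the SSH agent holds a DSA key.
agent_has_dsa_key() {
  # The opening parenthesis keeps "(ECDSA)" lines from matching.
  ssh-add -l 2>/dev/null | grep -q '(DSA)$'
}
```

For example, `agent_has_dsa_key && echo "add an ECDSA key"` prints the reminder only when the agent lists a DSA key.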

#### Add a key exchange method to an SSH server

To add a key exchange method that Claude Desktop accepts, follow these steps on the SSH server, or on the jump host if the text says `jump host`. To avoid locking yourself out, keep one SSH login open until a second login works.

1. If you sign in with a DSA key, [add an ECDSA key](#old-ssh-encryption-methods) first, because an updated server can refuse DSA keys.
2. Update OpenSSH.
3. Check `sshd_config` and the files in `/etc/ssh/sshd_config.d/`.
4. Add `ecdh-sha2-nistp521` to each `KexAlgorithms` line whose list doesn't start with a hyphen.
5. If you edited a line, test the configuration with `sudo sshd -t`, then reload `sshd`.
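
Steps 3 and 4 can be sketched as a read-only search that lists the lines still to edit. The name `kex_lines_to_edit` is hypothetical, and the sketch assumes unquoted `KexAlgorithms` values.

```bash
# Hypothetical helper: list the KexAlgorithms lines that need ecdh-sha2-nistp521.
# Usage: kex_lines_to_edit <config file>...
kex_lines_to_edit() {
  # Keep active lines whose list doesn't start with a hyphen,
  # then drop the lines that already name the method.
  grep -HniE '^[[:space:]]*KexAlgorithms[[:space:]=]+[^-[:space:]=]' "$@" |
    grep -v 'ecdh-sha2-nistp521'
}
```

For example, run `kex_lines_to_edit /etc/ssh/sshd_config /etc/ssh/sshd_config.d/*` from an account that can read those files. To see the list that `sshd` would use, run `sudo sshd -T | grep -i kexalgorithms`.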

### Remote setup failure after SSH login

These messages mean that the SSH login worked, but Claude Desktop couldn't copy Claude Code to `~/.claude/remote/` on the remote machine or start it there:

* `Remote setup failed` or `Setup didn’t finish`
* `Couldn’t set up Claude Code on <host>` or `Claude Code won’t start on <host>`

These codes, shown in square brackets in the message, have their own steps:

* **`[CLI_UNRESPONSIVE]`**: wait a minute, then try again
* **`[LINE_NOT_RUN]`**: do the checks that the message names. If a `ForceCommand` wrapper, a command filter, or a session recorder refuses Desktop's commands before your shell runs them, ask the machine's administrator to let your account's commands through unfiltered.
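
For `[LINE_NOT_RUN]`, a minimal sketch tests whether the machine runs a simple non-interactive command at all, assuming key-based sign-in. It doesn't reproduce Desktop's own commands, so a filter can let this probe through and still refuse Desktop. The name `remote_runs_commands` and the marker text are hypothetical.

```bash
# Hypothetical helper: check that a command sent over SSH reaches your shell.
# Usage: remote_runs_commands <SSH host>
remote_runs_commands() {
  marker="probe-$$"
  # -x requires a whole-line match, so a filter that quotes
  # the refused command in its message doesn't count as success.
  if ssh -o BatchMode=yes "$1" "echo $marker" 2>/dev/null | grep -qx "$marker"; then
    echo "command ran"
  else
    echo "command did not run"
    return 1
  fi
}
```

If the probe fails while an interactive `ssh` login works, tell the machine's administrator both results.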

For any other message, check the [remote machine requirements](/docs/en/desktop-ssh#remote-machine-requirements).

If you see the message again, or it only says to try again or ask the machine's administrator, send that administrator the full message, code included, and [Desktop's logs](#get-claude-desktops-logs).

## Stopped sessions

To continue a stopped task, see [Continue a task when you come back](/docs/en/desktop-ssh#continue-a-task-when-you-come-back).

### Error cards in a session

Some error cards in an SSH session report a stopped session, a missing conversation, a lost connection, or a folder that macOS can block:

| Card title | What it means | What to do |
| - | - | - |
| `Session was interrupted` | The session stopped, for example because the Claude Code process on the remote machine ended | Select **Try again** or send `continue`, unless the card says to send your message again |
| `<host> doesn’t have this conversation` | Claude Code didn't find the conversation's [saved history](/docs/en/sessions#where-transcripts-are-stored), which is under `~/.claude/projects/` on the remote machine by default | Restore `~/.claude/projects/` if it's missing for your SSH user, for example by mounting the home directory, then select **Try again**. If you select **Start fresh**, the session can't return to the earlier conversation. |
| `Lost connection to Claude Code on <host>` | Claude Desktop can't tell whether Claude Code's work on the remote machine is still in progress | If the work must not run twice, first check on the remote machine whether it has finished. If you select **Continue here anyway**, Claude Code can repeat that work. Don't run `claude --resume` for the conversation on the remote machine, because the conversation's Claude Code process may still be running. |
| `Couldn’t access this folder`, or `Couldn’t open this path` when you browse for a folder, on a macOS remote machine | macOS can keep SSH logins out of folders under `~/Desktop`, `~/Documents`, and `~/Downloads` | Move the project out of `~/Desktop`, `~/Documents`, or `~/Downloads` to another folder in your home directory. Alternatively, an administrator of that Mac can turn on [**Allow full disk access for remote users**](https://support.apple.com/guide/mac-help/mchlp1066/mac) under **System Settings > General > Sharing > Remote Login**. That setting gives every remote user full access to the disk on that Mac. |

If the same card keeps coming back, [get Desktop's logs](#get-claude-desktops-logs).

### Task stopped while you were away

While Claude Desktop is disconnected, a task can stop or wait, for example:

* **Claude Code's sign-in on the remote machine expired**: the task waits until Desktop reconnects, or stops with `Claude Code on <host> stopped when its sign-in ended`. To avoid this next time, follow [Keep a task running overnight](/docs/en/desktop-ssh#keep-a-task-running-overnight).
* **Claude needs an approval or an answer from you**: to have Claude ask less often, see [Reduce permission prompts and questions](/docs/en/desktop-ssh#reduce-permission-prompts-and-questions)

To continue a task that stopped while you were away, open its session, then select **Try again** or send a message in the task's conversation.
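
If you continue from a terminal on the remote machine instead, the warning that follows applies. This minimal sketch adds `--fork-session` unless it finds no candidate process. It assumes that a running Claude Code process has `claude` in its command line and that the `claude` command is on your `PATH`. The name `cautious_resume` is hypothetical.

```bash
# Hypothetical helper: resume a conversation, or fork it if it may still be in use.
# Usage: cautious_resume <session ID>
cautious_resume() {
  # Assumption: Claude Code processes have "claude" in their command line.
  rc=0
  pgrep -u "$(id -un)" -f claude >/dev/null || rc=$?

  if [ "$rc" -eq 1 ]; then
    # Exit status 1 means that pgrep ran and matched nothing.
    claude --resume "$1"
  else
    # A match, or a pgrep error: continue in a copy of the conversation.
    claude --resume "$1" --fork-session
  fi
}
```

The pattern is deliberately broad, because an unneeded fork is safer than two processes writing to one conversation.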

> [!WARNING]
>
> If you continue a conversation from a terminal on the remote machine, don't run `claude --resume` for it while its Claude Code process is still running. Both processes then write to the same conversation. If you aren't sure, add the `--fork-session` flag, which continues in a copy of the conversation. Both processes still work on the same files.

### Reconnect after sleep or a network loss

If you see `Can’t reach <host>, and automatic retries have stopped.`, select **Retry**. If **Retry** fails, [check whether `ssh` also fails in a terminal and follow the step for your result](#try-an-ssh-connection-in-a-terminal).

## SSH works in a terminal but not in Claude Desktop

The following SSH setups can work with `ssh` in a terminal and still fail to connect or work differently in Claude Desktop:

* [`ProxyJump`, SSH certificates, or Kerberos, on Windows](#proxyjump-certificates-and-kerberos-on-windows)
* [A `ProxyCommand` that needs shell variables or AWS credentials, on macOS or Linux](#shell-variables-and-aws-credentials-in-a-proxycommand)
* [A `RemoteCommand` that enters a container](#sessions-in-a-container)
* [Port forwarding](#reach-a-port-on-the-remote-machine)
* [A macOS remote machine that connects to other devices on its local network](#no-route-to-host-on-a-macs-local-network)

If you don't use any of these setups, [get Desktop's logs](#get-claude-desktops-logs) to troubleshoot the connection.

### `ProxyJump`, Kerberos, and host key check messages on Windows

If you see one of these messages on Windows, Claude Desktop is connecting with its own built-in SSH client instead of Microsoft's OpenSSH client:

* `ProxyJump isn’t supported`, or `<host> needs a jump host, which Claude can’t use here`
* `Kerberos isn’t supported`, or `<host> needs Kerberos, which Claude can’t use here`
* `Host key can’t be checked`, or `Claude can’t check <host>’s key here`

The built-in client also ignores some settings in your SSH config, such as the `CertificateFile` setting.

To connect through Microsoft's OpenSSH client, follow these steps:

**1. Replace a Microsoft Store install**

If you installed Desktop from the Microsoft Store, install it with the download buttons on the [Desktop page](/docs/en/desktop) so that Desktop can use Microsoft's OpenSSH client.

**2. Check the OpenSSH client's version**

In PowerShell, run `ssh -V`. The output must show `OpenSSH_for_Windows_` followed by version 9.4 or later.

**3. Install or update the client**

If the output shows anything else, add the **OpenSSH Client** optional feature in Windows and install pending Windows updates, or install [Microsoft's newer OpenSSH build](https://learn.microsoft.com/en-us/troubleshoot/windows-server/system-management-components/upgrade-in-box-openssh-to-latest-openssh-release).

Then quit and reopen Desktop.

If you see the same message again and someone else manages your Windows computer, send them [Desktop's logs](#get-claude-desktops-logs).

### `Proxy program not found`, or a `ProxyCommand` that works only in a terminal

On macOS and Linux, a `ProxyCommand` can work in your terminal and fail in Claude Desktop. One cause is an environment variable that the command needs but that your login shell doesn't export when Desktop starts. Export the variable in a shell startup file, such as `~/.zshrc`, then quit and reopen Desktop.

You can fix proxy program and AWS CLI errors on macOS and Linux in the following ways:

* **`Proxy program not found`, or `Install <host>’s proxy program, or fix its path`**: give the program's full path in the `ProxyCommand`, or export a `PATH` that includes its folder
* **`You must specify a region` or `Unable to locate credentials` from the AWS CLI**: if your shell exports `AWS_SESSION_TOKEN`, `AWS_SECURITY_TOKEN`, or `AWS_CREDENTIAL_EXPIRATION`, the `ProxyCommand` doesn't get the shell's AWS credentials, `AWS_REGION`, or `AWS_PROFILE`. In the `aws` command of your `ProxyCommand`, name a profile with `--profile`. The profile in `~/.aws/config` has to set a region and get credentials without input from you, such as with `credential_process`.
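
The following sketch applies both fixes, assuming that you connect through AWS Systems Manager Session Manager. The instance ID, the `aws` path, the profile name, the region, and the credential program are placeholder assumptions:

```text
# ~/.ssh/config: full path to aws, and an explicit profile (placeholder values)
Host devbox
  HostName i-0123456789abcdef0
  ProxyCommand /usr/local/bin/aws ssm start-session --target %h --document-name AWS-StartSSHSession --parameters portNumber=%p --profile ssh-proxy

# ~/.aws/config: a region, and credentials without input from you
# (get-aws-credentials is a hypothetical program)
[profile ssh-proxy]
region = us-east-1
credential_process = /usr/local/bin/get-aws-credentials
```

To find the full path on your computer, run `command -v aws`.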

### Sessions in a container

To run a session inside a container that publishes no SSH port, connect with a `ProxyCommand`. If the `~/.ssh/config` entry that you connect with uses `RemoteCommand` to enter a container, the session runs on the machine that `ssh` logs in to, not in the container.

The following `~/.ssh/config` entry starts an SSH server in the container for each connection. Replace the Docker container `devbox`, its user `dev`, and the machine `build.example.com` with your own:

```text theme={null}
Host devbox-container
  User dev
  ProxyCommand ssh build.example.com docker exec -i devbox /usr/sbin/sshd -i
```

If your entry for `build.example.com` sets `RemoteCommand` or `RequestTTY`, take both out. After that, `ssh build.example.com` opens a shell on that machine, not in the container.

The container needs the OpenSSH server and a host key that persists across image rebuilds, and `ssh` must log in as the container user (`dev` here) without prompting you. Run `ssh devbox-container` in a terminal on your computer. Fix what it reports, and run it again until it opens a shell in the container without a prompt:

* **`ssh` reports `Cannot execute command-line and remote command.` or `Bad packet length`**: your entry for `build.example.com` still sets `RemoteCommand` or `RequestTTY`
* **`ssh` reports `Connection closed by UNKNOWN port 65535`**: to test the container's SSH server setup, run `ssh build.example.com docker exec devbox /usr/sbin/sshd -t` in the same terminal.
  * If it prints `Missing privilege separation directory: /run/sshd`, create that folder in the container.
  * If it prints `no hostkeys available` and the container has host keys, add `-u root` after `exec` in this command and in the entry.

Then enter `devbox-container` in the **SSH host** field.
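
The `sshd -t` test can be sketched as a helper that maps the two messages in the list to their fixes and prints any other output unchanged. The name `check_container_sshd` is hypothetical.

```bash
# Hypothetical helper: test the container's SSH server setup.
# Usage: check_container_sshd <machine> <container>
check_container_sshd() {
  if out=$(ssh "$1" docker exec "$2" /usr/sbin/sshd -t 2>&1); then
    echo "sshd -t passed"
    return 0
  fi

  case $out in
    *"Missing privilege separation directory"*)
      echo "create /run/sshd in the container" ;;
    *"no hostkeys available"*)
      echo "if the container has host keys, add -u root after exec" ;;
    *)
      printf '%s\n' "$out" ;; # Unrecognized error: show it as is.
  esac
  return 1
}
```

With the names from the example entry, run `check_container_sshd build.example.com devbox`.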

### Reach a port on the remote machine

To open a dev server on the remote machine in your browser, forward its port in a terminal on your computer. Claude Desktop leaves port forwarding off on its connection to the remote machine.

This example forwards port 3000 on a remote machine that you reach with `ssh devbox`:

```bash theme={null}
ssh -N -L 3000:localhost:3000 devbox
```

Once connected, the command prints nothing. Leave it running, and open `http://localhost:3000`. If you need to specify an SSH port or a key to connect to the remote machine, pass the port with `-p` or the key with `-i`. If `ssh` prints `open failed: administratively prohibited`, ask the machine's administrator to enable `AllowTcpForwarding` in `sshd_config`.
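
A minimal sketch generalizes this command to a different local port and extra `-p` or `-i` options. The name `forward_port` is hypothetical, and `ExitOnForwardFailure` is an addition that makes `ssh` exit if it can't listen on the local port.

```bash
# Hypothetical helper: forward a remote port to a port on your computer.
# Usage: forward_port <SSH host> <remote port> <local port> [extra ssh options]
forward_port() {
  host=$1
  remote_port=$2
  local_port=$3
  shift 3

  # -L takes local_port:destination:remote_port. "localhost" resolves on the remote machine.
  ssh -N -o ExitOnForwardFailure=yes \
    -L "${local_port}:localhost:${remote_port}" "$@" "$host"
}
```

For example, if port 3000 is busy on your computer, run `forward_port devbox 3000 8080 -p 2222` and open `http://localhost:8080`.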

### `No route to host` on a Mac's local network

On a macOS remote machine, macOS can block your session from the Mac's local network. A command that connects to another device on that network then fails with `No route to host`, even though it works over `ssh` in a terminal.

To let the session reach the network, ask an administrator of that Mac to [add the network to the Mac's allowed local networks](https://developer.apple.com/documentation/technotes/tn3179-understanding-local-network-privacy), then restart the Mac. Every program on the Mac can then reach that network. The setting requires macOS 15.5 or later.

## API, proxy, and certificate errors

If your Linux remote machine needs a proxy or CA certificate and you see one of these messages, set the [proxy and CA variables](/docs/en/network-config) in `~/.claude/settings.json` on that machine:

* `The connection from <host> to the API failed`
* `Claude Code on <host> couldn’t verify the API connection’s certificate`

An SSH session can start without the proxy and CA variables that you set in these files:

* `/etc/profile`
* `~/.profile`
* `~/.bash_profile`
* `~/.zprofile`
* `~/.zshrc`

Keep any keys already in `settings.json` when you add the variables.

This example sets a proxy and a [CA certificate file](/docs/en/network-config#custom-ca-certificates):

```json theme={null}
{
  "env": {
    "HTTPS_PROXY": "http://proxy.example.com:8080",
    "NODE_EXTRA_CA_CERTS": "/etc/ssl/certs/example-ca.pem"
  }
}
```
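
To add these variables without losing existing keys, you can merge them in. This minimal sketch assumes that `jq` is installed on the remote machine. The name `add_proxy_env` is hypothetical.

```bash
# Hypothetical helper: merge the proxy and CA variables into a settings file.
# Usage: add_proxy_env <settings file> <proxy URL> <CA certificate file>
add_proxy_env() {
  file=$1
  mkdir -p "$(dirname "$file")"
  # Start from an empty object if the file is missing or empty.
  [ -s "$file" ] || printf '{}\n' > "$file"

  tmp=$(mktemp) || return 1
  # += merges into "env" and keeps every other key.
  if jq --arg proxy "$2" --arg ca "$3" \
    '.env += {HTTPS_PROXY: $proxy, NODE_EXTRA_CA_CERTS: $ca}' "$file" > "$tmp"; then
    cat "$tmp" > "$file"
    rm -f "$tmp"
  else
    # Invalid JSON: leave the original file unchanged.
    rm -f "$tmp"
    return 1
  fi
}
```

With the example values, run `add_proxy_env ~/.claude/settings.json http://proxy.example.com:8080 /etc/ssl/certs/example-ca.pem` on the remote machine.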

Then resend your message to Claude. If it still fails, start a new session. If the new session fails too, check whether [another file sets a proxy or CA variable](#change-a-variable-that-the-remote-machine-sets-elsewhere).

### Change a proxy or CA variable set outside `settings.json`

A session can still fail after you [add the variables to `settings.json`](#api-proxy-and-certificate-errors), or show `The proxy setting isn’t a valid URL`. Another file on your Linux remote machine may then set the same variable. That file's value can [take precedence](/docs/en/settings-reference#how-env-values-interact-with-your-shell) over the one in `settings.json`. To change the value in that file, follow these steps:

**1. List the remote machine's environment variables**

In a terminal on your computer, run `ssh devbox env`, with your own host in place of `devbox`.

**2. Change the variable**

If the output shows a proxy or CA variable, change it in the file that sets it, such as `~/.zshenv`, `/etc/environment`, or `~/.bashrc` on the remote machine.

**3. Stop Desktop's helper program so that sessions get the new value**

This step interrupts your running tasks. Quit Desktop and end the processes of the helper program that Desktop runs on the remote machine, as in the [steps that remove it](/docs/en/desktop-ssh-admin#remove-desktops-helper-and-claude-code-for-one-user). Stop before the step that deletes the `~/.claude/remote/` folder.
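
Steps 1 and 2 can be sketched as one search that you run on your computer. It checks only the three files that step 2 names. Including `HTTP_PROXY` and `NO_PROXY` in the pattern is an assumption, and the name `find_proxy_vars` is hypothetical.

```bash
# Hypothetical helper: show proxy and CA variables, and the files that set them.
# Usage: find_proxy_vars <SSH host>
find_proxy_vars() {
  # Assumption: these names cover the variables that you use. Matching ignores case.
  pattern='(https?_proxy|no_proxy|node_extra_ca_certs)='

  echo "== values =="
  ssh "$1" env | grep -iE "^$pattern" || echo "(none)"

  echo "== files =="
  # The remote shell expands ~. -s hides errors for files that don't exist.
  ssh "$1" "grep -sniHE '$pattern' ~/.zshenv /etc/environment ~/.bashrc" || true
}
```

A proxy URL can contain a username and password, so read the output before you share it.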

## MCP servers that are missing or wait for sign-in

If an MCP server from `claude_desktop_config.json` is missing from an SSH session or doesn't start there, enter `/mcp` in the prompt box to open the **MCP servers** dialog. Select the server in the dialog and read its status line to see why.

### Sign in to an MCP server on an SSH host

To sign in to an MCP server whose status line reads `Needs a browser sign-in on <host>.`, get the server's sign-in link from a terminal on the remote machine. Then open the link in a browser on your computer.

The following steps are for a Linux remote machine and an MCP server whose entry in your computer's `claude_desktop_config.json` runs [`mcp-remote`](https://www.npmjs.com/package/mcp-remote) without an `env` block:

**1. Stop your server's mcp-remote processes**

In a terminal on the remote machine, list your `mcp-remote` processes:

```bash theme={null}
pgrep -u "$(id -un)" -af '^[^ ]*node [^ ]*/mcp-remote '
```

If any lines contain your server's URL, run `kill` with the PID at the start of each one.

**2. Run the server's command**

In the same terminal, run your server's command from `claude_desktop_config.json`, as in this example, and leave it running:

```bash theme={null}
npx mcp-remote https://mcp.example.com/mcp
```

**3. Approve the sign-in**

In your computer's browser, open the link printed under `Please authorize this client by visiting:` and approve the sign-in. When the browser redirects to an `http://localhost:` URL, copy the full URL and ignore any page load error.

**4. Send the localhost URL to mcp-remote**

In a second terminal on the remote machine, run this command, which shows no prompt, then paste the `http://localhost:` URL and press **Enter**:

```bash theme={null}
read -r url && printf 'url = "%s"\n' "$url" | curl --noproxy localhost -K -
```

If the sign-in worked, the output includes `Authorization successful!`.

**5. Reconnect the server**

Press `Ctrl+C` in the first terminal. Then enter `/mcp` in Desktop's prompt box and select **Reconnect** in the server's row.
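
Step 1 can be sketched as one helper that reuses the same `pgrep` pattern and stops only the processes for your server. It assumes that the URL appears as its own argument in the command line. The name `stop_mcp_remote` is hypothetical.

```bash
# Hypothetical helper: stop the mcp-remote processes for one server URL.
# Usage: stop_mcp_remote <server URL>
stop_mcp_remote() {
  # Compare whole arguments, so that a longer URL with the same prefix doesn't match.
  pids=$(pgrep -u "$(id -un)" -af '^[^ ]*node [^ ]*/mcp-remote ' |
    awk -v url="$1" '{ for (i = 2; i <= NF; i++) if ($i == url) { print $1; break } }')

  printf '%s\n' "$pids" | while read -r pid; do
    if [ -n "$pid" ]; then kill "$pid"; fi
  done
}
```

For example, run `stop_mcp_remote https://mcp.example.com/mcp` on the remote machine.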

## Plugin hooks that don't run in an SSH session

When Claude Desktop copies a plugin to the remote machine, it can omit the plugin's [hooks](/docs/en/hooks). Omitted hooks don't run in SSH sessions. For example, Desktop omits them when your computer or the remote machine runs Windows.

> [!WARNING]
>
> If your organization relies on a hook to block actions, ask your administrator to [define the hook on the remote machine](/docs/en/desktop-ssh-admin#define-a-guardrail-hook).

You can make a plugin's hooks run in the following ways:

* **You see `<plugin> runs without its hooks on <host>` with a step to take**: follow the step, then start a new session
* **You see `A hook of the "<plugin>" plugin gave no usable answer`**: on the remote machine, install the programs that the hook's command calls, such as `python3` or `jq`
* **The plugin comes from your organization**: ask your organization's administrator to [define the hook on the remote machine](/docs/en/desktop-ssh-admin#define-a-guardrail-hook)
* **Any other plugin, unless your organization relies on its hook to block actions**: [install the plugin on the remote machine](#install-a-plugin-on-the-remote-machine). If your organization [limits hooks](/docs/en/desktop-ssh-admin#restrict-hooks-in-ssh-sessions), ask your administrator to [add the hook to managed settings](/docs/en/desktop-ssh-admin#define-a-guardrail-hook) instead.
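
For the `gave no usable answer` message, this minimal sketch lists the programs that the remote machine's shell can't find. The name `missing_programs` is hypothetical, and the sketch assumes that the session's `PATH` matches the `PATH` of the shell where you run it.

```bash
# Hypothetical helper: print each program that isn't on PATH.
# Usage: missing_programs <program>...
missing_programs() {
  for program in "$@"; do
    command -v "$program" >/dev/null 2>&1 || echo "$program"
  done
}
```

For example, run `missing_programs python3 jq` on the remote machine, and install any program that it prints.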

### Install a plugin on the remote machine

To run a plugin's hooks in SSH sessions, [install the plugin](/docs/en/plugins/install#install-a-plugin) in a terminal on the remote machine, from the plugin marketplace that you used on your computer. If the terminal doesn't find the `claude` command, [install Claude Code](/docs/en/setup#install-claude-code) on that machine first, because the Claude Code that Desktop installs there isn't on your `PATH`. Then start a new session and check that the hook runs.

## Get Claude Desktop's logs

To get `ssh.log`, Desktop's record of its SSH connections, open **Help > Troubleshooting** and select the item for your system:

* **macOS**: **Show Logs in Finder**
* **Windows**: **Show Logs in File Explorer**
* **Linux**: **Show Logs in File Manager**

Desktop saves a zip file of its logs in your Downloads folder.

> [!WARNING]
>
> Look through the files before you send them, because they can include names and other details from your environment.

Send the zip file to whoever manages the remote machine, and tell them which host failed and when, because the logs may not name the host. If you manage the machine yourself, see [Still stuck?](/docs/en/desktop#still-stuck).

## Related resources

* [SSH sessions in Claude Desktop](/docs/en/desktop-ssh)
* [Manage SSH sessions for your organization](/docs/en/desktop-ssh-admin)
* [SSH sessions with a third-party provider](https://claude.com/docs/third-party/claude-desktop/ssh-remote-sessions)