# Claude Code Desktop in WSL
Source: https://code.claude.com/docs/en/desktop-wsl

Run Code sessions inside a WSL 2 distribution on Windows

On Windows, the Code tab can run a session inside a WSL 2 distribution instead of on Windows itself. The session's Claude Code process, its tools, and git all execute inside the distribution and use its Linux toolchain and native Linux paths, so the session runs in the same environment your project targets.

Use a WSL session when your repository lives inside the distribution's filesystem. Accessing those files from Windows goes through a network filesystem, which is slow and breaks file watching. Running the session inside the distribution avoids both problems.
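
If you aren't sure where a repository lives, its path is usually a good hint. The following is a minimal sketch of that check, not something Desktop runs. The `lives_in_distribution` helper and the sample paths are hypothetical, and the sketch assumes Windows drives use WSL's default `/mnt/<drive letter>` mount points and that `\\wsl$\` is the older name for the `\\wsl.localhost\` share.

```python
import re


def lives_in_distribution(path: str) -> bool:
    """Hypothetical helper: guess whether a path is on a distribution's filesystem."""
    # From Windows, distribution files appear under a network share.
    # Assumption: \\wsl$\ is the older name for \\wsl.localhost\.
    if path.lower().startswith(("\\\\wsl.localhost\\", "\\\\wsl$\\")):
        return True
    # Assumption: Windows drives are mounted at the default /mnt/<drive letter>.
    if re.match(r"/mnt/[a-z](/|$)", path):
        return False
    # Treat any other absolute Linux path as belonging to the distribution.
    return path.startswith("/")


# Hypothetical sample paths.
print(lives_in_distribution("/home/you/project"))         # True
print(lives_in_distribution("/mnt/c/Users/you/project"))  # False
```

The check looks only at the path string, so symlinks or custom mount points can mislead it.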

## Requirements

* Windows 10 or 11 with [WSL 2](https://learn.microsoft.com/windows/wsl/install). WSL 1 isn't supported.
* At least one installed distribution (for example, Ubuntu).
* `git` installed inside the distribution.
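
One way to check these requirements from Windows is to list your distributions and try running `git` in each WSL 2 one. This is a minimal sketch with hypothetical helper names (`wsl2_distributions`, `has_git`). It assumes `wsl.exe --list --verbose` prints a header row followed by name, state, and version columns, encoded as UTF-16LE, with `*` marking the default distribution.

```python
import subprocess
import sys


def wsl2_distributions(listing: str) -> list:
    """Hypothetical helper: return the names of WSL 2 distributions in a listing."""
    names = []
    # Assumption: the first line is a header, and each row is name, state, version.
    for line in listing.splitlines()[1:]:
        fields = line.lstrip(" *").split()  # drop the default-distribution marker
        if len(fields) >= 3 and fields[-1] == "2":
            names.append(fields[0])
    return names


def has_git(distribution: str) -> bool:
    """Hypothetical helper: report whether `git --version` succeeds in a distribution."""
    result = subprocess.run(
        ["wsl.exe", "--distribution", distribution, "--exec", "git", "--version"],
        capture_output=True,
    )
    return result.returncode == 0


# wsl.exe is called only when this script runs on Windows.
if __name__ == "__main__" and sys.platform == "win32":
    raw = subprocess.run(
        ["wsl.exe", "--list", "--verbose"], capture_output=True, check=True
    ).stdout
    # Assumption: wsl.exe writes this listing as UTF-16LE.
    for name in wsl2_distributions(raw.decode("utf-16-le")):
        print(name, "has git" if has_git(name) else "is missing git")
```

Distributions still on WSL 1 are left out of the result because they aren't supported.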

## Start a WSL session

**1. Pick a distribution**

Start a new session in the Code tab, then pick one of your installed WSL 2 distributions:

* **With the prompt box in the middle of the window**: open the **Runs on** menu (the second control under the box), then the **Other machines** submenu. If the **Runs on** menu is hidden, open the folder menu (the first control) and look under **Environments > Other machines**.
* **With the prompt box anywhere else**: open the [environment selector](/docs/en/desktop#start-a-session) under the box, or above it in the [earlier layout](/docs/en/desktop#check-which-layout-you-have), and look under **WSL**.

**2. Choose a folder**

The session starts in the distribution's home directory. Use the folder picker to choose a project folder. Browsing happens inside the distribution, with Linux paths like `/home/you/project`.

**3. Trust the folder**

The first session in a folder shows the workspace trust dialog. You grant trust per distribution and folder. A folder you trust in one distribution isn't trusted in another distribution or at the same path on Windows.
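
You can think of trust as keyed on the pair of distribution and folder. The sketch below models that rule only; it isn't how Desktop stores trust. The `TrustModel` class, its methods, the use of `None` for Windows itself, and the distribution names are all illustrative assumptions.

```python
from typing import Optional, Set, Tuple


class TrustModel:
    """Hypothetical model of per-distribution, per-folder trust."""

    def __init__(self) -> None:
        # Each entry is (distribution, folder). Assumption: None stands for Windows.
        self._trusted: Set[Tuple[Optional[str], str]] = set()

    def grant(self, distribution: Optional[str], folder: str) -> None:
        """Record trust for this exact distribution and folder pair."""
        self._trusted.add((distribution, folder))

    def needs_dialog(self, distribution: Optional[str], folder: str) -> bool:
        """The dialog is needed unless this exact pair was trusted before."""
        return (distribution, folder) not in self._trusted


trust = TrustModel()
trust.grant("Ubuntu", "/home/you/project")
print(trust.needs_dialog("Ubuntu", "/home/you/project"))  # False
print(trust.needs_dialog("Debian", "/home/you/project"))  # True
print(trust.needs_dialog(None, "/home/you/project"))      # True
```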

The first session in a distribution takes a little longer to start while Claude sets up inside it. You can also open a `\\wsl.localhost\...` folder from the normal folder picker, and the folder reopens inside the distribution it belongs to.
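
A `\\wsl.localhost` path carries both pieces of information needed to reopen a folder: the distribution name and the Linux path inside it. This minimal sketch shows the mapping, assuming the path has the form `\\wsl.localhost\<distribution>\<path>`. The `split_wsl_path` helper and the sample path are hypothetical, not Desktop's own code.

```python
PREFIX = "\\\\wsl.localhost\\"


def split_wsl_path(unc_path: str) -> tuple:
    """Hypothetical helper: return (distribution, linux_path) for a WSL share path."""
    if not unc_path.lower().startswith(PREFIX):
        raise ValueError(f"not a wsl.localhost path: {unc_path}")
    # Assumption: the first segment after the prefix names the distribution.
    distribution, *segments = unc_path[len(PREFIX):].rstrip("\\").split("\\")
    if not distribution:
        raise ValueError("path does not name a distribution")
    # The remaining segments are relative to the distribution's root directory.
    return distribution, "/" + "/".join(segments)


# Hypothetical sample path.
print(split_wsl_path(r"\\wsl.localhost\Ubuntu\home\you\project"))
# ('Ubuntu', '/home/you/project')
```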

## What works in a WSL session

Parallel sessions, side chats, visual diff review, branch and pull request status, and worktrees all work, backed by the git and toolchain inside the distribution. "Open in editor" opens VS Code connected to the distribution through [Remote - WSL](https://code.visualstudio.com/docs/remote/wsl).

If a Desktop feature is unavailable or limited in a WSL session, check whether it's one of these:

* **Terminal and connectors**: your session may lack the [integrated terminal](/docs/en/desktop#run-commands-in-the-terminal), [connectors](/docs/en/desktop#connect-external-tools), or both. See [If the terminal or connectors are unavailable](#check-for-the-terminal-and-connectors).
* **[Plugins](/docs/en/desktop#install-plugins)**: not available in WSL sessions
* **File editing**: if the [file pane](/docs/en/desktop#open-and-edit-files) is view-only, ask Claude to edit the file
* **Attachments**: if the **+** menu shows **Add image** in place of **Add files or photos**, you can attach only images. See [Add files and context to prompts](/docs/en/desktop#add-files-and-context-to-prompts).

### If the terminal or connectors are unavailable

You can't turn on the integrated terminal or connectors for a WSL session in settings. What to do instead depends on how you access Claude:

* **Claude account**: [update Desktop](/docs/en/desktop#check-your-version).
* **[Third-party provider](/docs/en/third-party-integrations)**: the **Connectors** entry in the **+** menu works in WSL sessions from Claude Desktop v7.37095.0 on and is grayed out in earlier versions. If [your version](/docs/en/desktop#check-your-version) is earlier, select **Help > Check for Updates…**, or ask your administrator to update Desktop if you don't see that item. For a Microsoft Store install, update in the Store.
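
To tell whether a version is earlier than v7.37095.0, compare each dot-separated part as a number. This minimal sketch assumes versions are purely numeric with an optional leading `v`; the helper names and the older sample version are hypothetical.

```python
MINIMUM = (7, 37095, 0)  # first version with Connectors in WSL sessions for third-party providers


def parse_version(version: str) -> tuple:
    """Hypothetical helper. Assumption: numeric parts with an optional leading 'v'."""
    return tuple(int(part) for part in version.lstrip("v").split("."))


def connectors_available(version: str) -> bool:
    """Hypothetical helper: tuples compare part by part, left to right."""
    return parse_version(version) >= MINIMUM


print(connectors_available("v7.37095.0"))  # True
print(connectors_available("v7.9999.0"))   # False (hypothetical older version)
```

Comparing the raw strings would get the second case wrong, because `9` sorts after `3` even though 9999 is less than 37095.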

## Managed devices

On devices managed by an organization, WSL sessions may be unavailable. If a session fails to start with a message that the device is managed, your administrator controls that restriction. Administrators: see [how settings reach devices](/docs/en/admin-setup#decide-how-settings-reach-devices) in the deployment guide.