# Test and tune code review with /eval-builder
Source: https://code.claude.com/docs/en/eval-builder

Find out which of your past bugs `/code-review` catches, tune `REVIEW.md` from the results, and test Claude Approvals classifiers.

The `/eval-builder` command shows you which of your repository's past bugs [`/code-review`](/docs/en/code-review-local) misses, and helps you write [`REVIEW.md`](/docs/en/code-review-customize#use-review-md-for-review-only-rules) rules so that it catches more of them.

It builds an eval that runs `/code-review` on past pull requests from your Git history and checks whether the review would have caught their bugs.

The first time you run `/eval-builder`, Claude takes you through these steps:

1. **Find past bugs**: Claude finds pull requests that introduced a bug you later fixed, and saves them as a test set.
2. **Test the review**: `/code-review` reviews each pull request in the set as it was when you merged it, and you see which bugs it catches.
3. **Fix the gaps**: you add a rule to `REVIEW.md` for the bugs it missed, then run the test again to see whether the rule helped.

`/eval-builder` can also [test a custom classifier](#test-a-claude-approvals-classifier) for [Claude Approvals](/docs/en/approvals).

## When to use `/eval-builder`

Use `/eval-builder` when:

* **You want to evaluate `/code-review` on your own code**: see which past bugs it catches, and where it has gaps
* **A bug got through review**: find out why `/code-review` missed it, and close the gap with a `REVIEW.md` rule
* **You're changing your root `REVIEW.md`**: check that the change helps before you merge it

## Requirements for `/eval-builder`

`/eval-builder` is in public beta. To use it, you need:

* A [Claude subscription](/docs/en/feature-availability#features-that-require-a-claude-subscription). API keys aren't supported, so if you've set the [`ANTHROPIC_API_KEY` environment variable](/docs/en/authentication#authentication-precedence) in your shell or settings, remove it before you start Claude Code.
* Claude Code v2.1.346 or later
* Telemetry turned on. `DISABLE_TELEMETRY`, `CLAUDE_CODE_DISABLE_NONESSENTIAL_TRAFFIC`, and [a few other settings](/docs/en/env-vars#features-that-need-feature-flag-fetching) turn `/eval-builder` off.
* A full clone of a Git repository whose history includes bug fixes or reverts
* For code review evals, a session [model](/docs/en/model-config#setting-your-model) other than Claude Opus 5, such as Claude Opus 5.5, to run and score the reviews
* For code review evals on native Windows, [Git Bash](/docs/en/setup#install-on-native-windows)

On a Claude subscription, `/eval-builder` isn't available to organizations that have [HIPAA enabled](/docs/en/hipaa-setup).
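You can check some of these requirements from your repository root before you start. This minimal sketch covers the API key, the two named telemetry variables, the version, and the full clone. It assumes that `claude --version` prints a `major.minor.patch` number and that any non-empty value counts as set. The `run` and `find_problems` helpers are hypothetical and aren't part of Claude Code.

```python
import os
import re
import subprocess

MIN_VERSION = (2, 1, 346)
TELEMETRY_VARS = ("DISABLE_TELEMETRY", "CLAUDE_CODE_DISABLE_NONESSENTIAL_TRAFFIC")


def run(*cmd):
    """Hypothetical helper: return a command's stdout, or None if it fails."""
    try:
        result = subprocess.run(cmd, capture_output=True, text=True, check=True)
    except (OSError, subprocess.CalledProcessError):
        return None
    return result.stdout.strip()


def find_problems(env, version_output, shallow_output):
    """Hypothetical helper: list the requirements that look unmet."""
    problems = []
    # Assumption: any non-empty value counts as set.
    for name in ("ANTHROPIC_API_KEY", *TELEMETRY_VARS):
        if env.get(name):
            problems.append(f"unset {name}")

    # Assumption: the version output contains major.minor.patch.
    match = re.search(r"(\d+)\.(\d+)\.(\d+)", version_output or "")
    if match is None:
        problems.append("couldn't read the Claude Code version")
    elif tuple(map(int, match.groups())) < MIN_VERSION:
        problems.append("update Claude Code to v2.1.346 or later")

    # Git prints "true" for a shallow clone and "false" for a full one.
    if shallow_output != "false":
        problems.append("run from a full clone of a Git repository")
    return problems


if __name__ == "__main__":
    found = find_problems(
        os.environ,
        run("claude", "--version"),
        run("git", "rev-parse", "--is-shallow-repository"),
    )
    print("\n".join(found) or "no problems found")
```

The sketch reads only your shell environment, so check your settings files separately. If your clone is shallow, `git fetch --unshallow` downloads the rest of the history.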

## Use `/eval-builder` to test `/code-review`

To start an eval, open Claude Code in your terminal at your repository root and run `/eval-builder` at the prompt:

```text theme={null}
/eval-builder
```

Claude then takes you through building a test set, running an eval, growing the set, and tuning `REVIEW.md`. When you run the command again, Claude reuses your saved set.

### Build a test set

A test set is a list of past pull requests to run `/code-review` on. Some introduced a bug that you later fixed, and the others are healthy, with no known bug.

Claude finds the pull requests for you, and you check them:

1. Tell Claude where you record incidents, or have it use Git history alone. Claude finds up to three pull requests that introduced a bug, plus similar healthy ones.
2. Check that each pull request listed with a bug did introduce that bug, and that the description is right. Then tell Claude to save the set to the `.claude/code-review/eval/` folder.

To share the test set with your team, commit that folder.
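To get a rough idea of what Git history alone can offer, you can list the commits that were later reverted. This sketch isn't how `/eval-builder` searches. It only matches the default `This reverts commit <hash>` message that `git revert` writes, and the `find_reverts` helper is hypothetical.

```python
import re
import shutil
import subprocess

# %x1f separates the hash from the message, and %x1e ends each commit.
LOG_COMMAND = ["git", "log", "--grep=This reverts commit", "--format=%H%x1f%B%x1e"]
REVERT_PATTERN = re.compile(r"This reverts commit ([0-9a-f]{7,64})")


def find_reverts(log_output):
    """Hypothetical helper: return (reverted commit, reverting commit) pairs."""
    pairs = []
    for record in log_output.split("\x1e"):
        commit, _, message = record.strip().partition("\x1f")
        # One commit message can name more than one reverted commit.
        for reverted in REVERT_PATTERN.findall(message):
            pairs.append((reverted, commit))
    return pairs


if __name__ == "__main__" and shutil.which("git"):
    log = subprocess.run(LOG_COMMAND, capture_output=True, text=True).stdout
    for reverted, commit in find_reverts(log):
        print(f"{reverted[:10]} was reverted by {commit[:10]}")
```

A revert doesn't always mean a bug, and many bugs are fixed without one, so treat the output as a list of candidates to check.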

### Run an eval

An eval runs `/code-review` on each pull request in your test set and checks whether it reports the bugs you already know about. To start one, approve the run when Claude offers it. By default, `/code-review` reviews each pull request three times at `high` effort.
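The number of reviews grows with the size of your test set. This small sketch estimates it, assuming the default of three reviews per pull request and equal numbers of buggy and healthy pull requests. The `review_count` helper is hypothetical.

```python
def review_count(buggy_prs, healthy_prs, reviews_per_pr=3):
    """Hypothetical helper: estimate the reviews in one eval run."""
    return (buggy_prs + healthy_prs) * reviews_per_pr


# Assumption: as many healthy pull requests as buggy ones.
print(review_count(3, 3))    # 18
print(review_count(20, 20))  # 120
```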

> [!NOTE]
>
> Building the test set and running the eval both count toward your usage. Before each run, Claude shows the number of reviews and the run's cost limit, and your total can be higher than that limit.

### Read eval scores

When an eval finishes, Claude shows how many of the known bugs `/code-review` caught, and how many comments it made on healthy pull requests.

This shortened example is from a first run on a public repository:

```text theme={null}
Recall      3 of 4 findings caught
Noise       4.1 comments per review of a healthy PR, 0.3 of them important
```

These lines show how well `/code-review` did:

* **Recall**: how many of the known bugs `/code-review` caught. Each bug is one finding, and a pull request can have more than one. A bug counts as caught when more than half of its pull request's reviews give it a severity of important.
* **Noise**: how many comments `/code-review` makes, on average, when it reviews a healthy pull request. The count includes [nits and pre-existing bugs that a review can hide](/docs/en/code-review-local#show-nits-and-pre-existing-bugs). Comments that you label as real bugs don't count.
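The two definitions can be sketched in a few lines. The data layout, function names, and sample values here are assumptions for illustration, not the format that `/eval-builder` saves.

```python
def is_caught(severities):
    """A bug is caught when more than half of the reviews rate it important."""
    important = sum(severity == "important" for severity in severities)
    return 2 * important > len(severities)


def recall(findings):
    """Return (caught, total). Each finding maps to one severity per review."""
    return sum(is_caught(s) for s in findings.values()), len(findings)


def noise(healthy_reviews):
    """Return average (comments, important comments) per healthy review."""
    # Comments that you label as real bugs don't count.
    counted = [
        severity
        for review in healthy_reviews
        for severity, real_bug in review
        if not real_bug
    ]
    total = len(healthy_reviews)
    return len(counted) / total, counted.count("important") / total


# Hypothetical data. None means that a review didn't report the bug.
findings = {
    "bug-a": ["important", "important", "nit"],
    "bug-b": ["important", None, None],
    "bug-c": ["important", "important", "important"],
    "bug-d": ["important", None, "important"],
}
# Hypothetical data. Each comment is (severity, labeled as a real bug).
healthy_reviews = [
    [("nit", False), ("nit", False)],
    [("important", False), ("important", True), ("nit", False), ("nit", False)],
]

print(recall(findings))        # (3, 4)
print(noise(healthy_reviews))  # (2.5, 0.5)
```

With three reviews, a bug needs at least two important ratings, so `bug-b` counts as missed even though one review reported it.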

> [!NOTE]
>
> These scores are for the `/code-review` command. The [Code Review](/docs/en/code-review) service, which comments on your pull requests on GitHub, runs its own review, so its results can differ.

Each score combines the results from many pull requests. To see which bugs `/code-review` missed and why, ask Claude. The results are saved next to your test set, so you can ask about earlier runs too.

To label important comments on healthy pull requests as real bugs, ask Claude to list them. If noise drops after a `REVIEW.md` change, ask Claude which comments disappeared. Some may have been real bugs.

### Grow a test set

Before you test a `REVIEW.md` rule, have Claude add more pull requests to your test set. Aim for at least 20 that introduced a bug, and as many healthy ones, so that your scores are steady enough to compare.
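One way to see why size matters is the standard error of a proportion, which shrinks with the square root of the number of findings. This sketch assumes independent findings and a recall of 75%, as in the example run. The `standard_error` helper is hypothetical, and `/eval-builder` may measure steadiness differently.

```python
import math


def standard_error(recall, findings):
    """Hypothetical helper: standard error of a proportion, sqrt(p(1 - p) / n)."""
    return math.sqrt(recall * (1 - recall) / findings)


# Assumption: findings are independent and recall is 75%.
for n in (4, 20):
    step = 100 / n  # how far one finding moves recall, in percentage points
    error = 100 * standard_error(0.75, n)
    print(f"{n} findings: one finding = {step:.0f} points, error = {error:.0f} points")
# 4 findings: one finding = 25 points, error = 22 points
# 20 findings: one finding = 5 points, error = 10 points
```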

After you fix another bug, run `/eval-builder` again and have Claude add the pull request that introduced it.

### Tune `REVIEW.md`

Once your test set has 20 pull requests that introduced a bug, the eval holds back about a third of the set as a final check. You see only total scores for that third, so you can tell whether a rule also works on bugs you didn't write it for.
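This minimal sketch shows the idea of a held-back third. How `/eval-builder` picks those pull requests isn't documented here, so the hash ordering and the separate split of buggy and healthy pull requests are assumptions, and `split_test_set` is a hypothetical helper.

```python
import hashlib


def split_test_set(prs, min_buggy=20):
    """Hypothetical helper: split {pr: introduced_bug} into (visible, held back)."""
    buggy = [pr for pr, has_bug in prs.items() if has_bug]
    healthy = [pr for pr, has_bug in prs.items() if not has_bug]
    if len(buggy) < min_buggy:
        return sorted(prs), []  # too small to hold anything back

    held_back = []
    # Assumption: take a third of each group so both kinds are represented.
    for group in (buggy, healthy):
        # Ordering by hash gives the same split for the same test set.
        ordered = sorted(group, key=lambda pr: hashlib.sha256(pr.encode()).hexdigest())
        held_back += ordered[: round(len(group) / 3)]
    return sorted(set(prs) - set(held_back)), sorted(held_back)


# Hypothetical set: 20 buggy and 20 healthy pull requests.
prs = {f"pr-{i}": i < 20 for i in range(40)}
visible, held_back = split_test_set(prs)
print(len(visible), len(held_back))  # 26 14
```

If a rule raises recall on the visible pull requests but not on the held-back ones, it may fit only the bugs you wrote it for.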

Test each `REVIEW.md` rule before you merge it:

1. To keep your runs comparable, [disable auto-updates](/docs/en/setup#disable-auto-updates), and keep the same model and test set.
2. To see how much scores vary between identical runs, run the eval twice before you change `REVIEW.md`.
3. Add a rule to the `REVIEW.md` at your repository root, or ask Claude to suggest one. Create the file if you don't have one.
4. Run the eval again. Claude shows whether the scores changed by `more than chance`, and recommends whether to keep the rule.
5. To make [`/code-review` follow the rule](/docs/en/code-review-local#what-the-review-reads-and-edits), merge `REVIEW.md` into your default branch. The managed Code Review service [reads the same file](/docs/en/code-review-customize#which-branch-review-md-is-read-from), so its reviews can change too.
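The check that Claude uses in step 4 isn't documented here. As a stand-in, this sketch compares two runs with an exact two-sided sign test on the findings whose result changed. The `compare_runs` helper and the sample runs are hypothetical.

```python
from math import comb


def compare_runs(before, after):
    """Hypothetical helper: return (gained, lost, p-value) for {finding: caught} runs."""
    gained = sum(after[f] and not before[f] for f in before)
    lost = sum(before[f] and not after[f] for f in before)
    changed = gained + lost
    # Assumption: with no real effect, each change is equally likely to go either way.
    tail = sum(comb(changed, k) for k in range(min(gained, lost) + 1))
    return gained, lost, min(1.0, 2 * tail / 2**changed)


# Hypothetical runs on the same 20 findings.
baseline = {f"bug-{i}": i < 10 for i in range(20)}
rule_a = {f"bug-{i}": i < 16 for i in range(20)}       # gains 6, loses 0
rule_b = {f"bug-{i}": 1 <= i < 13 for i in range(20)}  # gains 3, loses 1

print(compare_runs(baseline, rule_a))  # (6, 0, 0.03125)
print(compare_runs(baseline, rule_b))  # (3, 1, 0.625)
```

Both rules raise recall, but only the first change would be unlikely by chance. The comparison pairs results by finding, which is one reason to keep the test set the same between runs.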

## Use `/eval-builder` to test an Approvals classifier

To check a [custom classifier's](/docs/en/approvals-classifiers) answers before you merge it, run `/eval-builder classifier` followed by the classifier's name at the Claude Code prompt in your terminal. Along with the [requirements for `/eval-builder`](#requirements), the classifier's [`outputs`](/docs/en/approvals-classifiers#outputs) key has to use `criteria` or `ordinal` types.

This example tests a classifier named `change_risk`:

```text theme={null}
/eval-builder classifier change_risk
```

Claude helps you pick past pull requests, and you say which answer the classifier should give for each one.

The eval then runs the classifier on them and shows how many answers were right, as in this shortened summary:

```text theme={null}
Right       5 of 6 answers (83%), each by more than half of its case's 3 reviews
Wrong       pr-2092 (high, expected risk = low)
```
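The summary counts an answer as right when more than half of its case's reviews match what you expected. This sketch reproduces that count. Only `pr-2092`, its `high` result, and its expected `low` come from the summary. The other cases, the per-review answers, and the `score_classifier` helper are hypothetical.

```python
from collections import Counter


def score_classifier(cases):
    """Hypothetical helper: return (right count, wrong cases) by majority vote."""
    wrong = []
    for pr, (expected, answers) in cases.items():
        # Right only when more than half of the reviews give the expected answer.
        if 2 * answers.count(expected) <= len(answers):
            most_common = Counter(answers).most_common(1)[0][0]
            wrong.append((pr, most_common, expected))
    return len(cases) - len(wrong), wrong


# Hypothetical data: {pr: (expected risk, one answer per review)}.
cases = {
    "pr-a": ("low", ["low", "low", "low"]),
    "pr-b": ("high", ["high", "high", "low"]),
    "pr-c": ("high", ["high", "high", "high"]),
    "pr-d": ("low", ["low", "high", "low"]),
    "pr-e": ("high", ["high", "high", "high"]),
    "pr-2092": ("low", ["high", "high", "low"]),
}

right, wrong = score_classifier(cases)
print(f"{right} of {len(cases)} ({right / len(cases):.0%})")  # 5 of 6 (83%)
print(wrong)  # [('pr-2092', 'high', 'low')]
```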

To fix a wrong answer, change the classifier's files in your working tree and run the eval again. Classifier evals also [count toward your usage](#run-an-eval).

## Related resources

* [Review locally with `/code-review`](/docs/en/code-review-local): run the review that `/eval-builder` tests
* [Customize Code Review](/docs/en/code-review-customize): write the `REVIEW.md` rules you test
* [Approvals classifiers](/docs/en/approvals-classifiers): write the custom classifier you test