# Extend Claude Code
Source: https://code.claude.com/docs/en/features-overview

Understand when to use CLAUDE.md, Skills, subagents, hooks, MCP, and plugins.

Claude Code combines a model that reasons about your code with [built-in tools](/docs/en/how-claude-code-works#tools) for file operations, search, execution, and web access. The built-in tools cover most coding tasks. This guide covers the extension layer: features you add to customize what Claude knows, connect it to external services, and automate workflows.

> [!NOTE]
>
> For how the core agentic loop works, see [How Claude Code works](/docs/en/how-claude-code-works).

**New to Claude Code?** Start with [CLAUDE.md](/docs/en/memory) for project conventions, then add other extensions [as specific triggers come up](#build-your-setup-over-time).

## Overview

Extensions plug into different parts of the agentic loop:

* **[CLAUDE.md](/docs/en/memory)** adds persistent context Claude sees every session
* **[Output styles](/docs/en/output-styles)** set Claude's role, tone, and response format for every response in a session
* **[Skills](/docs/en/skills)** add reusable knowledge and invocable workflows
* **[Code intelligence](/docs/en/tools-reference#lsp-tool-behavior)** connects Claude to a language server for symbol-level navigation and live type errors
* **[MCP](/docs/en/mcp)** connects Claude to external services and tools
* **[Subagents](/docs/en/sub-agents)** run their own loops in isolated context, returning summaries
* **[Dynamic workflows](/docs/en/workflows)** run many subagents from a script Claude writes, returning one result
* **[Cross-session messaging](/docs/en/cross-session-messaging)** lets Claude pass a message from one of your sessions to another
* **[Hooks](/docs/en/hooks-guide)** run your script, HTTP request, MCP tool call, prompt, or subagent when Claude Code reaches a lifecycle event
* **[Plugins](/docs/en/plugins/overview)** and **[marketplaces](/docs/en/plugins/overview)** package and distribute these features

[Skills](/docs/en/skills) are the most flexible extension. A skill is a markdown file containing knowledge, workflows, or instructions. You can invoke skills with a command like `/deploy`, or Claude can load them automatically when relevant. Skills can run in your current conversation or in an isolated context via subagents.
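
To make that concrete, here is a minimal sketch that writes a `/deploy` skill to disk. It assumes project skills live at `.claude/skills/<name>/SKILL.md` with `name` and `description` frontmatter, so confirm the layout in [Skills](/docs/en/skills). The checklist steps and the `write_skill` helper are hypothetical.

```python
import tempfile
from pathlib import Path

# Hypothetical skill: YAML frontmatter, then the instructions Claude follows.
SKILL = """\
---
name: deploy
description: Run the deployment checklist for this project
disable-model-invocation: true
---

1. Run the test suite and stop if anything fails.
2. Build the release artifact.
3. Ask for confirmation before publishing.
"""


def write_skill(project: Path, name: str, text: str) -> Path:
    """Hypothetical helper: write a project skill file and return its path."""
    # Assumed layout: .claude/skills/<name>/SKILL.md
    path = project / ".claude" / "skills" / name / "SKILL.md"
    path.parent.mkdir(parents=True, exist_ok=True)
    path.write_text(text, encoding="utf-8")
    return path


# Demo in a throwaway directory; pass your repository root for real use.
with tempfile.TemporaryDirectory() as tmp:
    created = write_skill(Path(tmp), "deploy", SKILL)
    print(created.relative_to(tmp).as_posix())  # .claude/skills/deploy/SKILL.md
```

Deploying has side effects, so the sketch sets `disable-model-invocation: true` and the skill runs only when you type `/deploy`. Drop that line for a reference skill that Claude should load on its own.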

## Match features to your goal

Features range from always-on context that Claude sees every session, to on-demand capabilities you or Claude can invoke, to background automation that runs on specific events. The table below shows what's available and when each one makes sense.

| Feature | What it does | When to use it | Example |
| - | - | - | - |
| **CLAUDE.md** | Persistent context loaded every conversation | Project conventions, "always do X" rules | "Use pnpm, not npm. Run tests before committing." |
| **[Output style](/docs/en/output-styles)** | Instructions that set Claude's role, tone, and response format for a whole session | A voice, length, or format you want in every response, or Claude working as something other than a software engineer | The built-in Concise style for shorter responses; a custom style that answers every question with a diagram first |
| **Skill** | Instructions, knowledge, and workflows Claude can use | Reusable content, reference docs, repeatable tasks | `/deploy` runs your deployment checklist; API docs skill with endpoint patterns |
| **Subagent** | Isolated execution context that returns summarized results | Context isolation, parallel tasks, specialized workers | Research task that reads many files but returns only key findings |
| **[Dynamic workflow](/docs/en/workflows)** | Script Claude writes that runs many subagents in the background | Work that outgrows a handful of subagents, or findings you want cross-checked | Audit a whole codebase, with a second set of agents verifying each finding |
| **[Cross-session messaging](/docs/en/cross-session-messaging)** | Claude delivers a message from one of your sessions to another | Sessions you run yourself that need each other's findings mid-task | One session warns another that a change it made breaks what the other is building on |
| **[Code intelligence](/docs/en/tools-reference#lsp-tool-behavior)** | Language-server navigation and diagnostics | Typed languages, large codebases where grep is slow or imprecise | Jump to a symbol's definition instead of reading the whole file |
| **MCP** | Connect to external services | External data or actions | Query your database, post to Slack, control a browser |
| **Hook** | Script, HTTP request, MCP tool call, prompt, or subagent triggered by events | Automation that must run on every matching event | Run ESLint after every file edit |
| **[Artifact](/docs/en/artifacts)** | Publish session output as a private, interactive web page | Output you want to see or share visually rather than as terminal text | An incident timeline that updates as Claude investigates |

**[Plugins](/docs/en/plugins/overview)** are the packaging layer. A plugin bundles skills, hooks, subagents, and MCP servers into a single installable unit. Plugin skills are namespaced (like `/my-plugin:review`) so multiple plugins can coexist. Use a plugin when you want to reuse the same setup across multiple repositories or distribute it to others through a **[marketplace](/docs/en/plugins/overview)**.
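
The packaging and namespacing can be sketched as a small scaffold. It assumes a plugin has a manifest at `.claude-plugin/plugin.json` and keeps skills under `skills/<name>/SKILL.md`, so check [Plugins](/docs/en/plugins/overview) for the full layout. The `scaffold_plugin` helper and the skill descriptions are hypothetical.

```python
import json
import tempfile
from pathlib import Path


def scaffold_plugin(root: Path, name: str, skills: dict[str, str]) -> list[str]:
    """Hypothetical helper: lay out a plugin and return its namespaced commands."""
    # Assumed manifest location and minimal contents.
    manifest = root / ".claude-plugin" / "plugin.json"
    manifest.parent.mkdir(parents=True, exist_ok=True)
    manifest.write_text(json.dumps({"name": name}, indent=2), encoding="utf-8")

    # Assumed layout: one directory per skill, each holding a SKILL.md file.
    for skill, description in skills.items():
        path = root / "skills" / skill / "SKILL.md"
        path.parent.mkdir(parents=True, exist_ok=True)
        path.write_text(
            f"---\nname: {skill}\ndescription: {description}\n---\n\n{description}.\n",
            encoding="utf-8",
        )

    # The plugin name prefixes each skill, so two plugins can both ship "review".
    return [f"/{name}:{skill}" for skill in skills]


with tempfile.TemporaryDirectory() as tmp:
    commands = scaffold_plugin(Path(tmp), "my-plugin", {"review": "Review the current diff"})
    print(commands)  # ['/my-plugin:review']
```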

### Build your setup over time

Each feature has a recognizable trigger, and most teams add them in roughly this order:

| Trigger | Add |
| :- | :- |
| Claude gets a convention or command wrong twice | Add it to [CLAUDE.md](/docs/en/memory) |
| You keep asking Claude to be shorter, explain more, or answer in the same format | Set an [output style](/docs/en/output-styles) |
| You keep typing the same prompt to start a task | Save it as a user-invocable [skill](/docs/en/skills) |
| You paste the same playbook or multi-step procedure into chat for the third time | Capture it as a [skill](/docs/en/skills) |
| You keep copying data from a browser tab Claude can't see | Connect that system as an [MCP server](/docs/en/mcp) |
| Claude reads many files to find where a symbol is defined or used | Install a [code intelligence plugin](/docs/en/plugins/code-intelligence) for your language |
| A side task floods your conversation with output you won't reference again | Route it through a [subagent](/docs/en/sub-agents) |
| You want something to happen every time without asking | Write a [hook](/docs/en/hooks-guide) |
| A second repository needs the same setup | Package it as a [plugin](/docs/en/plugins/overview) |

The same triggers tell you when to update what you already have. A repeated mistake or a recurring review comment is a CLAUDE.md edit, not a one-off correction in chat. A workflow you keep tweaking by hand is a skill that needs another revision.

### Compare similar features

Some features can seem similar. The comparisons below show how to tell them apart. For a deeper walkthrough of choosing between them, see [Steering Claude Code: when to use CLAUDE.md, skills, hooks, and subagents](https://claude.com/blog/steering-claude-code-skills-hooks-rules-subagents-and-more) on the blog.

> [tab] Skill vs Subagent
>
> Skills and subagents solve different problems:
>
> * **Skills** are reusable content you can load into any context
> * **Subagents** are isolated workers that run separately from your main conversation
>
> | Aspect | Skill | Subagent |
> | - | - | - |
> | **What it is** | Reusable instructions, knowledge, or workflows | Isolated worker with its own context |
> | **Key benefit** | Share content across contexts | Context isolation: work happens separately, and only a summary returns |
> | **[Context window](/docs/en/context-window) impact** | Adds to your main window | Uses a separate window with its own input and output tokens |
> | **Best for** | Reference material, invocable workflows | Tasks that read many files, parallel work, specialized workers |
>
> **Skills can be reference or action.** Reference skills provide knowledge Claude uses throughout your session (like your API style guide). Action skills tell Claude to do something specific (like `/deploy`, which runs your deployment workflow).
>
> **Use a subagent** when you need context isolation or when your context window is getting full. The subagent might read dozens of files or run extensive searches, but your main conversation receives only a summary. That also makes a subagent a good fit when you don't need the intermediate work to remain visible. Custom subagents can have their own instructions and can preload skills.
>
> **They can combine.** A subagent can preload specific skills (`skills:` field). A skill can run in isolated context using `context: fork`. See [Skills](/docs/en/skills) for details.

> [tab] CLAUDE.md vs Skill
>
> Both store instructions, but they load differently and serve different purposes.
>
> | Aspect | CLAUDE.md | Skill |
> | - | - | - |
> | **Loads** | Every session, automatically | On demand |
> | **Can trigger workflows** | No | Yes, with `/<name>` |
> | **Best for** | "Always do X" rules | Reference material, invocable workflows |
>
> **Put it in CLAUDE.md** if Claude should always know it: coding conventions, build commands, project structure, "never do X" rules.
>
> **Put it in a skill** if it's reference material Claude needs sometimes (API docs, style guides) or a workflow you trigger with `/<name>` (deploy, review, release).
>
> **Rule of thumb:** Keep CLAUDE.md under 200 lines. If it's growing, move reference content to skills or split into [`.claude/rules/`](/docs/en/memory#organize-rules-with-claude/rules/) files.

> [tab] CLAUDE.md vs Output style
>
> Both give Claude standing instructions. CLAUDE.md carries what Claude should know, and an output style sets how Claude responds.
>
> | Aspect | CLAUDE.md | Output style |
> | - | - | - |
> | **Holds** | Facts and rules about your project | A role, tone, and response format |
> | **Switching** | Always loaded | One active at a time; [switch styles](/docs/en/output-styles#change-your-output-style) whenever you want |
> | **Best for** | Build commands, conventions, "never do X" rules | Shorter responses, explanations alongside code, a non-engineering role |
>
> **Put it in CLAUDE.md** if it's true of the project whatever style you're in: coding conventions, build commands, project structure.
>
> **Use an output style** if it's about the response itself and you might want it off again: length, format, how much Claude explains, or a different role such as a writing assistant. Claude Code includes [built-in styles](/docs/en/output-styles#built-in-output-styles), and you can write your own.
>
> **They combine.** Claude treats both as instructions to follow, so neither is enforced. For anything that has to happen every time, use a [hook](/docs/en/hooks-guide).

> [tab] CLAUDE.md vs Rules vs Skills
>
> All three store instructions, but they load differently:
>
> | Aspect | CLAUDE.md | `.claude/rules/` | Skill |
> | - | - | - | - |
> | **Loads** | Every session | Every session, or when matching files are opened | On demand, when invoked or relevant |
> | **Scope** | Whole project | Can be scoped to file paths | Task-specific |
> | **Best for** | Core conventions and build commands | Language-specific or directory-specific guidelines | Reference material, repeatable workflows |
>
> **Use CLAUDE.md** for instructions every session needs: build commands, test conventions, project architecture.
>
> **Use rules** to keep CLAUDE.md focused. Rules with [`paths` frontmatter](/docs/en/memory#path-specific-rules) only load when Claude works with matching files, saving context.
>
> **Use skills** for content Claude only needs sometimes, like API documentation or a deployment checklist you trigger with `/<name>`.

> [tab] Subagent vs Dynamic workflow
>
> Both do work outside your main conversation. With subagents, Claude decides turn by turn what runs next. In a workflow, the script decides:
>
> * **Subagents** are workers Claude spawns, each returning a summary to the conversation that spawned it
> * **[Dynamic workflows](/docs/en/workflows)** are scripts Claude writes that run many subagents in the background and return one result
>
> **Use a subagent** when you need a quick, focused worker: research a question, verify a claim, review a file. The subagent does the work and returns a summary, so your main conversation stays clean. Subagents that Claude [named](/docs/en/sub-agents#subagent-names) when it spawned them can also [message each other](/docs/en/sub-agents#what-loads-at-startup).
>
> **Use a dynamic workflow** when a job [outgrows a handful of subagents](/docs/en/workflows#when-to-use-a-workflow), or when you want the findings cross-checked before you see them, such as a codebase-wide audit, a large migration, or a plan drafted from several angles. To start one, [ask for a workflow in your prompt](/docs/en/workflows#ask-for-a-workflow-in-your-prompt).
>
> **To pass a finding from one of your sessions to another**, ask the first session's Claude to send it. Claude delivers it with [cross-session messaging](/docs/en/cross-session-messaging). [Run agents in parallel](/docs/en/agents) compares the other ways to run more than one Claude at once, including sessions you hand off and check back on later.

> [tab] MCP vs Skill
>
> MCP connects Claude to external services. Skills extend what Claude knows, including how to use those services effectively.
>
> | Aspect | MCP | Skill |
> | - | - | - |
> | **What it is** | Protocol for connecting to external services | Knowledge, workflows, and reference material |
> | **Provides** | Tools and data access | Knowledge, workflows, reference material |
> | **Examples** | Slack integration, database queries, browser control | Code review checklist, deploy workflow, API style guide |
>
> These solve different problems and work well together:
>
> **MCP** gives Claude purpose-built tools for an external system, with the connection and authentication handled by the server.
>
> **Skills** give Claude knowledge about how to use those tools effectively, plus workflows you can trigger with `/<name>`. A skill might include your team's database schema and query patterns, or a `/post-to-slack` workflow with your team's message formatting rules.

> [tab] Hook vs Skill
>
> Claude Code runs a hook at a lifecycle event; it loads a skill into context for Claude to apply.
>
> | Aspect | Hook | Skill |
> | - | - | - |
> | **Runs** | A shell command, HTTP request, MCP tool call, LLM prompt, or subagent | Instructions Claude reads and follows |
> | **Triggered by** | [Lifecycle events](/docs/en/hooks#hook-events) such as `PostToolUse` or `SessionStart` | You typing `/<name>`, or Claude matching the description to your task |
> | **Determinism** | Fires on its event without Claude deciding | Claude interprets the instructions; outcome can vary |
> | **Context cost** | Zero unless the hook returns output | Description loads each session; full content loads when used |
> | **Best for** | Linting after edits, blocking unsafe commands, logging, notifications | Workflows that need reasoning, reference material, multi-step tasks |
>
> **Use a hook** when the action must happen the same way every time and doesn't need Claude to think. For example: format on save, reject `rm -rf /`, post a Slack message when a session ends.
>
> **Use a skill** when Claude should decide how to apply the steps, or when the content is knowledge rather than a script. For example: a `/release` checklist, your API style guide, a debugging playbook.
>
> **Put guardrails in hooks.** An instruction like "never edit `.env`" in CLAUDE.md or a skill is a request, not a guarantee. A `PreToolUse` hook that blocks the edit is enforcement. If a rule must hold every time, make it a hook rather than a prompt instruction.
>
> **Pair a hook with a skill.** Use a `PostToolUse` hook to run your linter and [send the errors to Claude](/docs/en/hooks#exit-code-2-behavior-per-event). To give Claude your own rules for fixing the errors, write a skill such as `/fix-lint`.
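
The `.env` guardrail from the Hook vs Skill comparison could look like this minimal sketch. It assumes a command hook receives the event as JSON on stdin with the target path at `tool_input.file_path`, that exit code 2 blocks a `PreToolUse` call and passes stderr to Claude, and that the settings shape shown is current. Verify these in [Hooks](/docs/en/hooks). The script path, the `--hook` flag, and the `check` function are hypothetical.

```python
import json
import sys
from pathlib import PurePath

# Assumed settings shape; the script path and --hook flag are hypothetical.
SETTINGS = {
    "hooks": {
        "PreToolUse": [
            {
                "matcher": "Edit|Write",
                "hooks": [
                    {
                        "type": "command",
                        "command": "python3 .claude/hooks/block_env.py --hook",
                    }
                ],
            }
        ]
    }
}


def check(event: dict) -> tuple[int, str]:
    """Return (exit code, message) for one hook event."""
    # Assumed payload field: tool_input.file_path.
    path = event.get("tool_input", {}).get("file_path", "")
    if PurePath(path).name == ".env":
        # Assumption: exit code 2 blocks the tool call.
        return 2, f"Blocked: {path} must not be edited."
    return 0, ""


if __name__ == "__main__":
    if "--hook" in sys.argv:
        # Hook mode: read the event, report any message, exit with the verdict.
        code, message = check(json.load(sys.stdin))
        if message:
            print(message, file=sys.stderr)
        sys.exit(code)
    # Without the flag, print the settings fragment that registers the hook.
    print(json.dumps(SETTINGS, indent=2))
```

The matcher covers only the `Edit` and `Write` tools, so a shell command that writes to `.env` would need its own check.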

### Precedence among personal, project, and organization features

Personal features apply only to you, project features are shared with your team through the repository, and organization features come from your administrators. If you have the same feature in two places, such as a personal and a project `deploy` skill, what Claude Code uses depends on the feature:

* **CLAUDE.md files and hooks:** all of them apply. When [CLAUDE.md](/docs/en/memory#how-claude-md-files-load) instructions conflict, Claude may follow either one, so keep them consistent. See [hook locations](/docs/en/hooks#hook-locations) for settings that disable some hooks.
* **Skills, subagents, and MCP servers with the same name:** only one applies. If your organization deploys one through [managed settings](/docs/en/managed-settings#delivery-mechanisms), Claude Code uses that one over any that you saved for yourself or in the project. Otherwise, it uses the one that ranks first:
  * [Skills](/docs/en/skills#resolve-skills-that-share-a-name): your personal skill over the project's. A [plugin skill](/docs/en/plugins/components#skills) is prefixed with the plugin's name, so you can use both it and your own.
  * [Subagents](/docs/en/sub-agents#choose-the-subagent-scope): the project's over your personal one.
  * [MCP servers](/docs/en/mcp#scope-hierarchy-and-precedence): the server you added for yourself in this project, then the project's shared one, then the one you added for all your projects.
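
These rules can be modeled as a lookup. This is a sketch of the ordering described above, not Claude Code's own resolution logic. The scope labels, feature keys, and the `resolve` function are hypothetical names, and the model leaves out plugin skills and the settings that disable hooks.

```python
# Hypothetical labels. For these features, every definition applies.
ADDITIVE = {"claude_md", "hook"}

# For same-name definitions of these features, the first scope present wins.
PRECEDENCE = {
    "skill": ["managed", "personal", "project"],
    "subagent": ["managed", "project", "personal"],
    "mcp": ["managed", "personal_this_project", "project", "personal_all_projects"],
}


def resolve(feature: str, defined_in: set[str]) -> list[str]:
    """Return the scopes whose definition applies for one feature name."""
    if feature in ADDITIVE:
        return sorted(defined_in)
    for scope in PRECEDENCE[feature]:
        if scope in defined_in:
            return [scope]
    return []


both = {"personal", "project"}
print(resolve("skill", both))      # ['personal']
print(resolve("subagent", both))   # ['project']
print(resolve("claude_md", both))  # ['personal', 'project']
```

Skills and subagents rank personal and project definitions in opposite orders, so the same pair of locations gives a different winner for each.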

### Combine features

Each extension solves a different problem: CLAUDE.md handles always-on context, skills handle on-demand knowledge and workflows, MCP handles external connections, subagents handle isolation, and hooks handle automation. Real setups combine them based on your workflow.

For example, you might use CLAUDE.md for project conventions, a skill for your deployment workflow, MCP to connect to your database, and a hook to run linting after every edit. Each feature handles what it's best at.
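
The linting hook in that setup might look like the sketch below, with a Python syntax check (`ast.parse`) standing in for a real linter such as ESLint. It assumes a `PostToolUse` command hook receives JSON on stdin with the edited path at `tool_input.file_path`, and that exiting with code 2 sends stderr to Claude (see [exit code 2 behavior](/docs/en/hooks#exit-code-2-behavior-per-event)). The `lint` and `handle` functions and the `--hook` flag are hypothetical.

```python
import ast
import json
import sys
from pathlib import Path


def lint(path: str) -> str:
    """Stand-in linter: return a syntax error message, or "" if the file parses."""
    try:
        ast.parse(Path(path).read_text(encoding="utf-8"), filename=path)
    except SyntaxError as err:
        return f"{path}:{err.lineno}: {err.msg}"
    return ""


def handle(event: dict) -> tuple[int, str]:
    """Return (exit code, message) for one post-edit event."""
    # Assumed payload field: tool_input.file_path.
    path = event.get("tool_input", {}).get("file_path", "")
    if not path.endswith(".py") or not Path(path).is_file():
        return 0, ""
    error = lint(path)
    # Assumption: exit code 2 surfaces stderr to Claude so it can fix the file.
    return (2, error) if error else (0, "")


# The hypothetical --hook flag keeps the script from waiting on stdin otherwise.
if __name__ == "__main__" and "--hook" in sys.argv:
    code, message = handle(json.load(sys.stdin))
    if message:
        print(message, file=sys.stderr)
    sys.exit(code)
```

The hook stays silent on clean edits, so it adds context only when there is something to fix.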

| Pattern | How it works | Example |
| - | - | - |
| **Skill + MCP** | MCP provides the connection; a skill teaches Claude how to use it well | MCP connects to your database, a skill documents your schema and query patterns |
| **Skill + Subagent** | A skill spawns subagents for parallel work | `/audit` skill kicks off security, performance, and style subagents that work in isolated context |
| **CLAUDE.md + Skills** | CLAUDE.md holds always-on rules; skills hold reference material loaded on demand | CLAUDE.md says "follow our API conventions," a skill contains the full API style guide |
| **Hook + MCP** | A hook triggers external actions through MCP | Post-edit hook sends a Slack notification when Claude modifies critical files |
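
As a rough sketch of the Skill + Subagent pattern, the script below builds an `/audit` skill and three subagent definitions, each preloading a checklist through the `skills:` field. It assumes subagents live at `.claude/agents/<name>.md` and skills at `.claude/skills/<name>/SKILL.md`, so confirm both in [Subagents](/docs/en/sub-agents) and [Skills](/docs/en/skills). The reviewer names, checklist skill names, prompts, and helper functions are hypothetical.

```python
# Hypothetical review areas, taken from the /audit example.
AREAS = ["security", "performance", "style"]


def agent_file(area: str) -> str:
    """Subagent definition that preloads one hypothetical checklist skill."""
    return (
        "---\n"
        f"name: {area}-reviewer\n"
        f"description: Reviews code for {area} issues\n"
        "skills:\n"
        f"  - {area}-checklist\n"
        "---\n\n"
        f"Review the code for {area} issues and return only key findings.\n"
    )


def audit_skill(areas: list[str]) -> str:
    """Skill whose instructions ask Claude to fan out to the reviewers."""
    names = ", ".join(f"{area}-reviewer" for area in areas)
    return (
        "---\n"
        "name: audit\n"
        "description: Audit the codebase with parallel reviewers\n"
        "---\n\n"
        f"Run these subagents in parallel: {names}.\n"
        "Merge their summaries into one report.\n"
    )


# Map each assumed file path to its contents.
files = {f".claude/agents/{area}-reviewer.md": agent_file(area) for area in AREAS}
files[".claude/skills/audit/SKILL.md"] = audit_skill(AREAS)

for path, text in files.items():
    print(f"# {path}\n{text}")
```

Each reviewer reads files in its own context, so only the three summaries reach your main conversation. The checklist skills have to exist separately for the preload to work.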

## Understand context costs

Every feature you add consumes some of Claude's context. Too much can fill up your context window, but it can also add noise that makes Claude less effective; skills may not trigger correctly, or Claude may lose track of your conventions. Understanding these trade-offs helps you build an effective setup. For an interactive view of how these features combine in a running session, see [Explore the context window](/docs/en/context-window).

### Context cost by feature

Each feature has a different loading strategy and context cost:

| Feature | When it loads | What loads | Context cost |
| - | - | - | - |
| **CLAUDE.md** | Session start | Content of each file that loads at session start | Every request |
| **Output styles** | Session start, and again when you switch styles | The active style's full instructions; nothing for the Default style | Every request |
| **Skills** | Session start + when used | Descriptions at start, full content when used | Low (descriptions every request)\* |
| **MCP servers** | Session start | Tool names; full schemas on demand | Low until a tool is used |
| **Code intelligence** | After file edits and on demand | Diagnostics after edits; symbol locations on lookup | Low; reduces file reads elsewhere |
| **Subagents** | When spawned | Fresh context with specified skills, or the parent conversation for a [fork](/docs/en/sub-agents#fork-the-current-conversation) | Isolated from main session |
| **Hooks** | On trigger | Nothing (runs externally) | Zero, unless hook returns additional context |

\*Set [`disable-model-invocation: true`](/docs/en/skills#control-who-invokes-a-skill) in a skill's frontmatter to keep its description out of Claude's context. For a skill you didn't write, set [`skillOverrides`](/docs/en/skills#override-skill-visibility-from-settings) in settings to do the same without editing its file.
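
A back-of-the-envelope sketch shows how placement changes the cost of the same content. The token counts, session length, placement labels, and `session_tokens` function are made up for illustration. The model also assumes loaded content stays in context for the rest of the session, ignoring compaction and caching.

```python
# Hypothetical sizes, in tokens, for an API style guide.
BODY = 4000
DESCRIPTION = 50


def session_tokens(placement: str, requests: int, first_use: int) -> int:
    """Sum the guide's tokens over all requests (numbered from 1)."""
    total = 0
    for request in range(1, requests + 1):
        loaded = request >= first_use  # assumption: stays loaded once used
        if placement == "claude_md":
            total += BODY  # full content in every request
        elif placement == "skill":
            total += DESCRIPTION + (BODY if loaded else 0)
        elif placement == "user_only_skill":
            total += BODY if loaded else 0  # no description in context
        else:
            raise ValueError(f"unknown placement: {placement}")
    return total


# A 20-request session that first needs the guide at request 15.
print(session_tokens("claude_md", 20, 15))        # 80000
print(session_tokens("skill", 20, 15))            # 25000
print(session_tokens("user_only_skill", 20, 15))  # 24000
```

Under these assumptions, the savings come mostly from deferring the body. A guide needed from the first request gains nothing from moving to a skill.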

### Understand how features load

Features load at different points in your session. The tabs below explain when each one loads and what goes into context.

![Context loading: CLAUDE.md loads at session start and stays in every request. MCP tool names load at start with full schemas deferred until use. Skills load descriptions at start, full content on invocation. Subagents get isolated context. Hooks run externally.](https://mintcdn.com/claude-code/gL7ZNMqlDOLl_1GR/images/context-loading.svg?fit=max\&auto=format\&n=gL7ZNMqlDOLl_1GR\&q=85\&s=58de81c4e5e3037d22826e38819f4244)

> [tab] CLAUDE.md
>
> **When:** Session start.
>
> **What loads:** Content of each CLAUDE.md file that loads at session start (managed, user, and project levels).
>
> **Inheritance:** Claude reads CLAUDE.md files from your working directory and the directories above it. It discovers nested ones under your working directory as it works with files there. See [How CLAUDE.md files load](/docs/en/memory#how-claude-md-files-load) for details. If a nested CLAUDE.md is over its [per-file size limit](/docs/en/memory#claude-ignores-the-end-of-my-subdirectory-claude-md), Claude receives only the start of the file.
>
> > [!TIP]
> >
> > Keep CLAUDE.md under 200 lines. Move reference material to skills, which load on demand. To get [trim proposals for a checked-in CLAUDE.md](/docs/en/memory#my-claude-md-is-too-large), run `/doctor`.

> [tab] Skills
>
> Skills are extra capabilities in Claude's toolkit. They can be reference material (like an API style guide) or invocable workflows you trigger with `/<name>` (like `/deploy`). Claude Code includes [bundled skills](/docs/en/commands) like `/code-review`, `/batch`, and `/debug`. You can also create your own.
>
> **When:** Depends on the skill's configuration. By default, descriptions load at session start and full content loads when used. For user-only skills (`disable-model-invocation: true`), nothing loads until you invoke them.
>
> **What loads:** For model-invocable skills, Claude sees names and descriptions in every request. When you invoke a skill with `/<name>` or Claude loads it automatically, the full content loads into your conversation.
>
> **How Claude chooses skills:** Claude matches your task against skill descriptions to decide which are relevant. If descriptions are vague or overlap, Claude may load the wrong skill or miss one that would help. To tell Claude to use a specific skill, invoke it with `/<name>`.
>
> **Context cost:** Low until used. User-only skills have zero cost until invoked.
>
> **In subagents:** The full content of skills listed in a subagent's `skills` field [loads into its context at launch](/docs/en/sub-agents#preload-skills-into-subagents), rather than on demand. Subagents can still discover and invoke unlisted project, user, and plugin skills through the Skill tool.
>
> > [!TIP]
> >
> > Use `disable-model-invocation: true` for skills with side effects. This saves context and ensures they run only when you name them.

> [tab] MCP servers
>
> **When:** Session start.
>
> **What loads:** Tool names and server instructions from connected servers. Full JSON schemas stay deferred until Claude needs a specific tool.
>
> **Context cost:** [Tool search](/docs/en/mcp#scale-with-mcp-tool-search) is on by default, so idle MCP tools consume minimal context.
>
> > [!TIP]
> >
> > Run `/mcp` to see each server's connection status. Run `/context all` to see how many tokens each loaded MCP tool uses. Claude Code [reconnects to remote servers automatically](/docs/en/mcp#automatic-reconnection) if they drop, and you can disconnect servers you're not actively using.

> [tab] Code intelligence
>
> **When:** After file edits, and on demand when Claude navigates code.
>
> **What loads:** Type errors and warnings after each file edit. Definition, reference, and type information when Claude looks up a symbol.
>
> **Context cost:** Low. Symbol lookups often replace broad file reads, so net context use can go down.
>
> > [!TIP]
> >
> > The LSP tool is inactive until you install a [code intelligence plugin](/docs/en/plugins/code-intelligence) for your language.

> [tab] Subagents
>
> **When:** On demand, when you or Claude spawns one for a task.
>
> **What loads:** Fresh, isolated context that includes:
>
> * The agent's own system prompt
> * Full content of skills listed in the agent's `skills:` field
> * CLAUDE.md and git status. The built-in Explore and Plan agents [start with neither](/docs/en/sub-agents#what-loads-at-startup), and an agent whose definition sets [`omitClaudeMd`](/docs/en/sub-agents#supported-frontmatter-fields) starts without the user, project, and local CLAUDE.md files.
> * Whatever context the lead agent passes in the prompt
>
> For a [fork](/docs/en/sub-agents#fork-the-current-conversation), Claude Code loads the parent's conversation so far, system prompt, and tools instead.
>
> **Context cost:** Isolated from main session.
>
> > [!TIP]
> >
> > Use subagents for work that doesn't need your full conversation context. Their isolation keeps intermediate output out of your main session.

> [tab] Hooks
>
> **When:** On trigger. Claude Code runs hooks at specific lifecycle events like tool execution, session boundaries, prompt submission, permission requests, and compaction. See [Hooks](/docs/en/hooks) for the full list.
>
> **What loads:** Nothing by default. Hooks execute outside the main conversation.
>
> **Context cost:** Zero, unless the hook returns output that gets added as messages to your conversation.
>
> > [!TIP]
> >
> > Hooks are ideal for side effects (linting, logging) that don't need to affect Claude's context.
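
The inheritance rule in the CLAUDE.md tab can be sketched as two directory walks: upward at session start, and into nested directories as Claude works with files there. This models the description above, not Claude Code's loader. It skips the managed and user levels and the size limit, and the function names and sample tree are hypothetical.

```python
import tempfile
from pathlib import Path

NAME = "CLAUDE.md"


def startup_files(cwd: Path) -> list[Path]:
    """Files in the working directory and every directory above it."""
    return [d / NAME for d in (cwd, *cwd.parents) if (d / NAME).is_file()]


def on_demand_files(cwd: Path, touched: Path) -> list[Path]:
    """Files in directories strictly below cwd that contain the touched file."""
    return [
        d / NAME
        for d in touched.parents
        if cwd in d.parents and (d / NAME).is_file()
    ]


# Hypothetical tree with a CLAUDE.md in repo, repo/app, and repo/app/api.
with tempfile.TemporaryDirectory() as tmp:
    repo = Path(tmp) / "repo"
    api = repo / "app" / "api"
    api.mkdir(parents=True)
    for directory in (repo, repo / "app", api):
        (directory / NAME).write_text("# Conventions\n", encoding="utf-8")

    cwd = repo / "app"
    print("startup:", startup_files(cwd))
    print("on demand:", on_demand_files(cwd, api / "routes.py"))
```

Starting in `repo/app`, the files in `repo/app` and `repo` load up front, while the one in `repo/app/api` waits until Claude works with a file there.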

## Learn more

Each feature has its own guide with setup instructions, examples, and configuration options.

> [card] [CLAUDE.md](/docs/en/memory)
>
> Store project context, conventions, and instructions

> [card] [Skills](/docs/en/skills)
>
> Give Claude domain expertise and reusable workflows

> [card] [Subagents](/docs/en/sub-agents)
>
> Offload work to isolated context

> [card] [Dynamic workflows](/docs/en/workflows)
>
> Run many subagents from one script

> [card] [Cross-session messaging](/docs/en/cross-session-messaging)
>
> Let Claude message your other sessions

> [card] [MCP](/docs/en/mcp)
>
> Connect Claude to external services

> [card] [Hooks](/docs/en/hooks-guide)
>
> Automate actions with hooks

> [card] [Plugins](/docs/en/plugins/overview)
>
> Bundle and share feature sets

> [card] [Marketplaces](/docs/en/plugins/create-marketplace)
>
> Host and distribute plugin collections