# Claude Code GitHub Actions
Source: https://code.claude.com/docs/en/github-actions

Run Claude Code in GitHub Actions workflows to respond to @claude mentions, automate tasks, and turn issues into pull requests

[Claude Code GitHub Actions](https://github.com/anthropics/claude-code-action) is a GitHub Action that runs Claude Code inside your repository's workflows. Mention `@claude` in a pull request or issue comment to have Claude analyze code, implement changes, and push commits. You can also give the Claude Code GitHub Action a prompt to run automatically on any GitHub event. Use it to turn issues into pull requests, fix bugs from a comment, or automate recurring tasks.

Several products share the Claude Code name. This page covers the `claude-code-action` workflow integration, which you configure with workflow files in your repository. For the related products, see:

* [Code Review](/docs/en/code-review): automatic review on every pull request, without writing a workflow
* [Claude Code in the cloud](/docs/en/claude-code-on-the-web): Claude Code sessions that run on cloud infrastructure instead of your machine
* [Claude Agent SDK](/docs/en/agent-sdk/overview): custom automation outside GitHub Actions. The Claude Code GitHub Action is built on the SDK
* [GitHub Enterprise Server](/docs/en/github-enterprise-server): Claude Code with self-hosted GitHub

## Setup

You can set up the Claude Code GitHub Action in one of two ways:

* **Quick setup**: run `/install-github-app` from Claude Code, which sets up the authentication secret and workflow files for you
* **Manual setup**: install the app, add the secret, and copy the workflow file into your repository yourself. Use this path when you don't run Claude Code locally, when the command fails, or when you want full control of the workflow files

For either path, you need admin access to the repository.

### Quick setup

`/install-github-app` works only with github.com repositories. If your repository's git remote is on gitlab.com or bitbucket.org, the command prints a notice and exits instead of starting setup. To run Claude Code from GitLab pipelines, see [Claude Code GitLab CI/CD](/docs/en/gitlab-ci-cd).

During quick setup, you install the Claude GitHub App in your browser, then create and merge a pull request.

**1. Sign in to the GitHub CLI**

Install the [GitHub CLI](https://cli.github.com). If you aren't signed in yet, run `gh auth login` in your shell.

**2. Start setup from Claude Code**

In your shell, run `claude` in the repository you want to connect. At the Claude Code prompt, run `/install-github-app`.

If setup reports missing GitHub CLI permissions, run the command it prints and start again.

**3. Install the Claude GitHub App**

When the [Claude GitHub App](https://github.com/apps/claude) page opens in your browser, install the app and give it access to your repository. Then return to Claude Code and press Enter.

**4. Select the workflows**

Select **Set up GitHub Actions workflows**. To stop with only the app installed, decline the workflow setup and run `/install-github-app` again later.

In the workflow list, deselect the `@claude` mentions workflow or the pull request review workflow if you don't want both.

If the repository already has a `claude.yml` workflow file, an update prompt replaces the workflow list. To keep your file, select **Skip workflow update (configure secrets only)**, then skip the pull request step.

**5. Choose a credential for the workflows**

When asked, choose between creating a long-lived token with your Claude subscription and pasting in an API key. If Claude Code already has an API key, you skip this question and use that key.

By default, Claude Code saves the credential as a repository secret, named `ANTHROPIC_API_KEY` for an API key or `CLAUDE_CODE_OAUTH_TOKEN` for a subscription token.

**6. Confirm the changes**

When Claude Code lists the planned changes to your repository, select **Yes, make these changes**.

**7. Create and merge the pull request**

Claude Code pushes a branch with the workflow files, already set to use your secret, and opens GitHub with a pull request ready for you to create. Create and merge that pull request to turn on the workflows. To test mentions, tag `@claude` in an issue comment.

To stop setup partway through, press Esc in Claude Code. Claude Code finishes any change it's already writing to the repository and doesn't start new ones. The closing message lists what already happened in the repository, such as a pushed branch or a saved secret.

If you select the review workflow, Claude posts each review on the pull request. Claude [skips some pull requests](#run-a-skill), such as drafts.

To update a review workflow file created before Claude Code v2.1.229, add both of the following:

* `--comment` to the `prompt` line, as in the [review example](#run-a-skill)
* The example's `claude_args` line

> [!NOTE]
>
> * When you install the GitHub App, you grant it several permissions. See [GitHub App permissions](#github-app-permissions) for the full set
> * Quick setup works with the Claude API and Claude subscriptions. If you use Amazon Bedrock, Google Cloud's Agent Platform, or Microsoft Foundry, see [Use Claude Code GitHub Actions with cloud providers](/docs/en/github-actions-cloud-providers)

### Manual setup

To configure the Claude Code GitHub Action without running `/install-github-app`, install the app, add a secret, and copy a workflow file yourself:

**1. Install the Claude GitHub App**

Install the [Claude GitHub App](https://github.com/apps/claude) on your repository. The Claude Code GitHub Action relies on three of the app's permissions:

* **Contents**: read and write, so Claude can modify repository files
* **Issues**: read and write, so Claude can respond to issues
* **Pull requests**: read and write, so Claude can create PRs and push changes

During installation, you also grant permissions that other Claude features use. See [GitHub App permissions](#github-app-permissions) for the full set.

**2. Add an authentication secret**

Add one of the following secrets to your repository, depending on how you authenticate. See GitHub's guide to [using secrets in GitHub Actions](https://docs.github.com/en/actions/security-guides/using-secrets-in-github-actions).

* `ANTHROPIC_API_KEY`: a Claude API key from the [Claude Console](https://platform.claude.com)
* `CLAUDE_CODE_OAUTH_TOKEN`: an OAuth token that authenticates with your Claude subscription, available on Pro, Max, Ultra, Team, and Enterprise plans. Generate one by running `claude setup-token` locally. See [Generate a long-lived token](/docs/en/authentication#generate-a-long-lived-token)

In workflow files, pass the secret to the matching input: `anthropic_api_key` for an API key, or `claude_code_oauth_token` for an OAuth token.
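
As a minimal sketch of that mapping, the following fragment shows the action step once for each credential type. It assumes you saved the secret under the default name for its type. Keep only the step that matches your secret.

```yaml theme={null}
steps:
  # Option A: authenticate with a Claude API key
  - uses: anthropics/claude-code-action@v1
    with:
      anthropic_api_key: ${{ secrets.ANTHROPIC_API_KEY }}

  # Option B: authenticate with a Claude subscription token
  - uses: anthropics/claude-code-action@v1
    with:
      claude_code_oauth_token: ${{ secrets.CLAUDE_CODE_OAUTH_TOKEN }}
```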

**3. Copy the workflow file**

Copy [examples/claude.yml](https://github.com/anthropics/claude-code-action/blob/main/examples/claude.yml) into your repository's `.github/workflows/` directory. The file is a working workflow, not just an example. Without any changes, it authenticates with the `ANTHROPIC_API_KEY` secret and has Claude respond whenever someone mentions `@claude` in an issue or pull request. If you added `CLAUDE_CODE_OAUTH_TOKEN` instead, change the workflow's `anthropic_api_key` line to `claude_code_oauth_token: ${{ secrets.CLAUDE_CODE_OAUTH_TOKEN }}`.

> [!TIP]
>
> After setup, test the Claude Code GitHub Action by tagging `@claude` in an issue or PR comment.

### Set up for an organization

With quick setup or manual setup, you configure one repository at a time. To roll the Claude Code GitHub Action out across an organization, do the following:

* Install the [Claude GitHub App](https://github.com/apps/claude) once at the organization level, choosing all repositories or a selected list
* Store the authentication secret as an organization-level Actions secret so each repository doesn't need its own copy
* Add the workflow file to each repository that should run the Claude Code GitHub Action, or define the job once as a [reusable workflow](https://docs.github.com/en/actions/using-workflows/reusing-workflows) that each repository calls
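
The reusable workflow option might look like the following sketch. The `my-org/shared-workflows` repository and the `claude-shared.yml` file name are hypothetical, and the sketch assumes `ANTHROPIC_API_KEY` is an organization-level secret that each calling repository can read. The shared repository defines the job once:

```yaml theme={null}
# Hypothetical location: my-org/shared-workflows/.github/workflows/claude-shared.yml
name: Claude (shared)
on:
  workflow_call:
    secrets:
      ANTHROPIC_API_KEY:
        required: true
jobs:
  claude:
    runs-on: ubuntu-latest
    steps:
      # Checks out the calling repository, not the shared one
      - uses: actions/checkout@v6
        with:
          fetch-depth: 1
      - uses: anthropics/claude-code-action@v1
        with:
          anthropic_api_key: ${{ secrets.ANTHROPIC_API_KEY }}
```

Each repository then keeps a short caller that sets the trigger and permissions:

```yaml theme={null}
name: Claude Code
on:
  issue_comment:
    types: [created]
jobs:
  claude:
    if: contains(github.event.comment.body, '@claude')
    # A called workflow can't gain permissions beyond what the caller grants
    permissions:
      contents: write
      pull-requests: write
      issues: write
      id-token: write
      actions: read
    # Hypothetical repository and file name
    uses: my-org/shared-workflows/.github/workflows/claude-shared.yml@main
    secrets:
      ANTHROPIC_API_KEY: ${{ secrets.ANTHROPIC_API_KEY }}
```

If the shared repository is private, its Actions settings must allow access from the organization's other repositories.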

For a secret shared across repositories, use a Claude Console API key that keeps working after its creator leaves, such as a [service account key](https://platform.claude.com/docs/en/manage-claude/api-keys#key-types) scoped to one [Console workspace](https://platform.claude.com/docs/en/manage-claude/workspaces). Avoid an OAuth token, which is tied to the subscription of the person who ran `claude setup-token`.

To avoid storing a long-lived secret entirely, authenticate through workload identity federation, where the Claude Code GitHub Action exchanges the workflow's GitHub OpenID Connect (OIDC) token for Claude API access through a Claude Console service account. Set these inputs:

* `anthropic_federation_rule_id`: the federation rule ID, `fdrl_...`
* `anthropic_organization_id`: your Anthropic organization ID
* `anthropic_service_account_id`: the service account ID, `svac_...`. Optional, since the federation rule you create in the Console already targets a service account
* `anthropic_workspace_id`: the workspace ID, `wrkspc_...`. Optional when the federation rule targets a single workspace

Grant the workflow the `id-token: write` permission, which the Claude Code GitHub Action needs for the federation exchange even when you pass your own `github_token`. See the [Claude Code GitHub Action's setup guide](https://github.com/anthropics/claude-code-action/blob/main/docs/setup.md) for the Console-side configuration.
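
A minimal sketch of a job that uses federation follows. It assumes you store the IDs as Actions variables, and the variable names (`ANTHROPIC_FEDERATION_RULE_ID` and the rest) are hypothetical. It also assumes the Console-side configuration is already in place.

```yaml theme={null}
jobs:
  claude:
    runs-on: ubuntu-latest
    permissions:
      contents: write
      pull-requests: write
      issues: write
      id-token: write # needed for the federation exchange
    steps:
      - uses: actions/checkout@v6
      - uses: anthropics/claude-code-action@v1
        with:
          # No anthropic_api_key input. The variable names below are hypothetical
          anthropic_federation_rule_id: ${{ vars.ANTHROPIC_FEDERATION_RULE_ID }}
          anthropic_organization_id: ${{ vars.ANTHROPIC_ORGANIZATION_ID }}
          # Optional when the federation rule targets a single workspace
          anthropic_workspace_id: ${{ vars.ANTHROPIC_WORKSPACE_ID }}
```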

For data handling and retention questions in a security review, see [data usage](/docs/en/data-usage) and [security](/docs/en/security).

### Uninstall

To remove the Claude Code GitHub Action, undo each piece of the setup that applies to your installation:

* **Workflow files**: delete the workflows that use `anthropics/claude-code-action` from `.github/workflows/`. If you used quick setup, look for `claude.yml` and, if you selected the review workflow, `claude-code-review.yml`. With the workflows deleted, the Claude Code GitHub Action no longer runs
* **Secrets**: delete the `ANTHROPIC_API_KEY` or `CLAUDE_CODE_OAUTH_TOKEN` secret from the repository, and from organization-level Actions secrets if you [shared it across repositories](#set-up-for-an-organization). Deleting a secret doesn't revoke the credential it held. To retire an API key entirely, also delete the key in the [Claude Console](https://platform.claude.com)
* **GitHub App**: uninstall the Claude GitHub App in your repository or organization settings under GitHub Apps, but only if you don't use it for another Claude feature, such as Code Review or web auto-fix

If you configured a [cloud provider](/docs/en/github-actions-cloud-providers), also delete the provider secrets, such as `AWS_ROLE_TO_ASSUME`, the `GCP_*` secrets, or the `AZURE_*` secrets, and uninstall the custom GitHub App along with its `APP_ID` and `APP_PRIVATE_KEY` secrets.

### GitHub App permissions

The [Claude GitHub App](https://github.com/apps/claude) is shared by every Claude feature that integrates with GitHub, including the Claude Code GitHub Action, [Code Review](/docs/en/code-review), and [auto-fix for pull requests](/docs/en/claude-code-on-the-web#auto-fix-pull-requests) in cloud sessions. A GitHub App has a single permission set covering all of its features, so the set includes some permissions that the Claude Code GitHub Action doesn't use.

When you install the app, you grant the following permissions:

| Permission | Access |
| - | - |
| Actions | Read and write |
| Administration | Read |
| Checks | Read and write |
| Contents | Read and write |
| Dependabot alerts | Read |
| Discussions | Read and write |
| Issues | Read and write |
| Members | Read |
| Merge queues | Read |
| Metadata | Read |
| Pull requests | Read and write |
| Repository creation | Read and write |
| Repository hooks | Read and write |
| Statuses | Read |
| Workflows | Read and write |

The permission set can also change ahead of the features that use it. When the app requests a permission it didn't have before, GitHub prompts the account owner to approve it (an organization owner, for an organization install). The installation keeps its old permissions until the owner approves. For example, when Actions access changes from read to write, the app can re-run workflows rather than only view runs and logs, so GitHub asks the owner to approve the change.

When you install the app, you accept its full permission set. GitHub doesn't let you accept a subset. If your organization wants to grant only the permissions the Claude Code GitHub Action uses, create a custom GitHub App with the Contents, Issues, and Pull requests permissions instead, following the [Claude Code GitHub Action's setup guide](https://github.com/anthropics/claude-code-action/blob/main/docs/setup.md). A custom app covers only the Claude Code GitHub Action. Code Review and web auto-fix still require the official app.
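
One way to use a custom app is to mint an installation token at the start of the job and pass it as `github_token`. This sketch assumes GitHub's `actions/create-github-app-token` action at `v2`, with the app's credentials stored in `APP_ID` and `APP_PRIVATE_KEY` secrets. The setup guide remains the reference for the supported configuration.

```yaml theme={null}
steps:
  # Assumption: actions/create-github-app-token@v2 mints the custom app's token
  - id: app-token
    uses: actions/create-github-app-token@v2
    with:
      app-id: ${{ secrets.APP_ID }}
      private-key: ${{ secrets.APP_PRIVATE_KEY }}
  - uses: actions/checkout@v6
  - uses: anthropics/claude-code-action@v1
    with:
      anthropic_api_key: ${{ secrets.ANTHROPIC_API_KEY }}
      # GitHub operations use the custom app instead of the Claude GitHub App
      github_token: ${{ steps.app-token.outputs.token }}
```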

For details on how the Claude Code GitHub Action limits what Claude can do with these permissions, see the [security documentation](https://github.com/anthropics/claude-code-action/blob/main/docs/security.md).

## Interactive and automation modes

The Claude Code GitHub Action detects how to run from your workflow configuration:

* **Interactive mode**: when the workflow provides no `prompt` input, Claude waits for the trigger phrase (`@claude` by default) and responds to the request that contains it. The phrase can appear in an issue or pull request comment, in a pull request review, or in the body or title of a newly opened issue. Progress and results appear as a comment on the triggering issue or PR.
* **Automation mode**: when the workflow provides a `prompt` input, Claude runs without waiting for a mention, subject to the [checks on who can trigger runs](#who-can-trigger-runs). Claude can post to the issue or pull request when the prompt directs it to and it has a tool that can post, as in the [code-review example](#run-a-skill).
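
As a rough illustration, these two steps differ only in the `prompt` input, which is what selects the mode. The prompt text is a made-up example, and each step would normally live in its own workflow.

```yaml theme={null}
steps:
  # Interactive mode: no prompt, so Claude waits for the trigger phrase
  - uses: anthropics/claude-code-action@v1
    with:
      anthropic_api_key: ${{ secrets.ANTHROPIC_API_KEY }}

  # Automation mode: a prompt is set, so Claude doesn't wait for a mention
  - uses: anthropics/claude-code-action@v1
    with:
      anthropic_api_key: ${{ secrets.ANTHROPIC_API_KEY }}
      prompt: "Summarize the changes in this pull request" # hypothetical prompt
```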

### Who can trigger runs

In both modes, the Claude Code GitHub Action runs two checks on the triggering actor before Claude starts, and the run fails when either check rejects it:

* **Write access**: on issue and pull request events, the triggering user must have write access to the repository. To allow specific users without write access, set `allowed_non_write_users` and pass your own `github_token` input. Events that no user authors, such as a `schedule` trigger, skip this check.
* **Human actor**: on every event, the Claude Code GitHub Action rejects a bot actor unless you list it in `allowed_bots`, which keeps bots from triggering Claude in a loop. This check also applies to scheduled runs, which GitHub attributes to a repository user, usually the one who last changed the workflow's `cron` schedule. If that user is a bot, list it in `allowed_bots`.
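
The following sketch relaxes both checks for specific accounts. The account names are hypothetical, and the comma-separated format is an assumption, so confirm the exact format in the action's configuration reference.

```yaml theme={null}
steps:
  - uses: anthropics/claude-code-action@v1
    with:
      anthropic_api_key: ${{ secrets.ANTHROPIC_API_KEY }}
      # allowed_non_write_users requires passing your own token
      github_token: ${{ secrets.GITHUB_TOKEN }}
      # Hypothetical accounts. Comma-separated format is assumed
      allowed_non_write_users: "external-user-a,external-user-b"
      allowed_bots: "my-release-bot"
```

Commits made with the default `GITHUB_TOKEN` don't trigger other workflows, so pass a custom app token instead if CI must run on Claude's commits.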

## Example use cases

The [examples directory](https://github.com/anthropics/claude-code-action/tree/main/examples) contains ready-to-use workflows for different scenarios.

The examples on this page show API key authentication. If you authenticate with a Claude subscription, replace the `anthropic_api_key` line in any example with `claude_code_oauth_token: ${{ secrets.CLAUDE_CODE_OAUTH_TOKEN }}`.

### Respond to @claude mentions

This workflow runs the Claude Code GitHub Action in interactive mode, so Claude responds whenever someone mentions `@claude` in an issue or PR comment.

```yaml theme={null}
name: Claude Code
on:
  issue_comment:
    types: [created]
  pull_request_review_comment:
    types: [created]
jobs:
  claude:
    if: contains(github.event.comment.body, '@claude')
    runs-on: ubuntu-latest
    permissions:
      contents: write
      pull-requests: write
      issues: write
      id-token: write
      actions: read
    steps:
      - uses: actions/checkout@v6
        with:
          fetch-depth: 1
      - uses: anthropics/claude-code-action@v1
        with:
          anthropic_api_key: ${{ secrets.ANTHROPIC_API_KEY }}
```

These parts of the workflow aren't boilerplate:

* `id-token: write`: required for the Claude Code GitHub Action's default GitHub App authentication
* `actions: read`: lets Claude read CI results on PRs
* `actions/checkout`: gives Claude a local copy of the repository to work in
* `if`: keeps runners from starting on comments that don't mention `@claude`. The Claude Code GitHub Action also checks the trigger phrase itself before responding

Once the workflow is in place, mention `@claude` in any issue or PR comment with a request:

```text wrap theme={null}
@claude implement this feature based on the issue description
@claude how should I implement user authentication for this endpoint?
@claude fix the TypeError in the user dashboard component
```

Claude replies in a comment on the same issue or PR and updates it as it works.

### Run a skill

The `prompt` input accepts a [skill](/docs/en/skills) invocation as well as plain text:

* For a skill in your repository's `.claude/skills/` directory, run `actions/checkout` before the `anthropics/claude-code-action` step so the skill files are available on the runner, then pass `/skill-name` as the `prompt`.
* For a skill packaged in a [plugin](/docs/en/plugins/overview), install the plugin with the `plugin_marketplaces` and `plugins` inputs, then pass the namespaced `/plugin-name:skill-name` as the `prompt`. The `plugins` input takes `plugin-name@marketplace-name`, where the marketplace name comes from the marketplace's own manifest rather than its repository URL.
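
For the repository case, a minimal sketch might look like this. The `release-notes` skill is hypothetical and assumed to live under `.claude/skills/release-notes/`, and the manual `workflow_dispatch` trigger is an arbitrary choice.

```yaml theme={null}
name: Run Repository Skill
on:
  workflow_dispatch: # assumed trigger; run it from the Actions tab
jobs:
  skill:
    runs-on: ubuntu-latest
    permissions:
      contents: read
      id-token: write
    steps:
      # Checkout comes first so .claude/skills/ exists on the runner
      - uses: actions/checkout@v6
      - uses: anthropics/claude-code-action@v1
        with:
          anthropic_api_key: ${{ secrets.ANTHROPIC_API_KEY }}
          prompt: "/release-notes" # hypothetical skill name
```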

The following workflow installs the `code-review` plugin and runs its skill when a pull request is opened, updated, reopened, or marked ready for review. It runs the same plugin as the review workflow from quick setup. Use a workflow like this when you want to control the prompt, model, and triggers yourself. For automatic reviews without maintaining a workflow file, see [Code Review](/docs/en/code-review).

On public repositories, GitHub withholds secrets from runs triggered by fork pull requests, so the review runs only on pull requests from branches in the same repository.

```yaml theme={null}
name: Code Review
on:
  pull_request:
    types: [opened, synchronize, ready_for_review, reopened]
jobs:
  review:
    runs-on: ubuntu-latest
    permissions:
      contents: read
      pull-requests: read
      issues: read
      id-token: write
    steps:
      - uses: actions/checkout@v6
        with:
          fetch-depth: 1
      - uses: anthropics/claude-code-action@v1
        with:
          anthropic_api_key: ${{ secrets.ANTHROPIC_API_KEY }}
          plugin_marketplaces: "https://github.com/anthropics/claude-plugins-official.git"
          plugins: "code-review@claude-plugins-official"
          prompt: "/code-review:code-review --comment ${{ github.repository }}/pull/${{ github.event.pull_request.number }}"
          claude_args: '--allowedTools "mcp__github_inline_comment__create_inline_comment"'
```

Two lines in this workflow control where the review goes:

* **`--comment`**: keep this flag to get the review on the pull request, as an inline comment on each issue that Claude finds or one summary comment when it finds none.
* **`claude_args`**: keep this line even though the skill's own `allowed-tools` frontmatter names the same tool, because the Claude Code GitHub Action starts the MCP server that posts inline comments only when `--allowedTools` in `claude_args` names it.

Claude skips the following pull requests:

* Draft and closed pull requests
* Pull requests it judges not to need a review, such as automated or trivial ones
* Pull requests that already have a comment from Claude

### Run on a schedule

To run the Claude Code GitHub Action on a cron schedule, add a `schedule` trigger and a `prompt` input. GitHub runs scheduled workflows only from the default branch and disables the schedule in public repositories after 60 days without repository activity.

This workflow generates a report at 09:00 UTC each day. If you trust everyone who writes the commits and issues that Claude reads, add `display_report: "true"` under `with:` to see the report in the run's summary. Anyone who can view the run can read it.

```yaml theme={null}
name: Daily Report
on:
  schedule:
    - cron: "0 9 * * *"
jobs:
  report:
    runs-on: ubuntu-latest
    permissions:
      contents: read
      issues: read
      id-token: write
    steps:
      - uses: anthropics/claude-code-action@v1
        with:
          anthropic_api_key: ${{ secrets.ANTHROPIC_API_KEY }}
          prompt: "Generate a summary of yesterday's commits and open issues in ${{ github.repository }}"
          claude_args: |
            --model claude-opus-5-5
            --allowedTools "mcp__github__list_commits,mcp__github__list_issues"
```

The workflow's `claude_args` input [passes CLI arguments](#pass-cli-arguments) that select the model and allow two GitHub MCP tools. Claude reads commits and issues through the GitHub API with those tools, so you can omit the checkout step.

## Best practices

### Define project standards in CLAUDE.md

Create a `CLAUDE.md` file in your repository root to define code style guidelines, review criteria, project-specific rules, and preferred patterns. Claude follows these guidelines when creating PRs and responding to requests. See the [memory documentation](/docs/en/memory) for details.

### Protect your credentials

> [!WARNING]
>
> Never commit API keys or OAuth tokens directly to your repository. Always store them as GitHub Secrets and reference them in workflows, for example `anthropic_api_key: ${{ secrets.ANTHROPIC_API_KEY }}`.

Grant the workflow only the permissions it needs, and review Claude's changes before merging.

For security guidance including permissions and authentication, see the [Claude Code Action security documentation](https://github.com/anthropics/claude-code-action/blob/main/docs/security.md).

### Manage costs

Each run consumes two kinds of resources:

* **GitHub Actions minutes**: the Claude Code GitHub Action runs on GitHub-hosted runners, which consume your GitHub Actions minutes. See [GitHub's billing documentation](https://docs.github.com/en/billing/managing-billing-for-your-products/managing-billing-for-github-actions/about-billing-for-github-actions) for pricing and minute limits.
* **API tokens**: each interaction consumes tokens based on the length of prompts and responses, task complexity, and codebase size. See [Claude's pricing page](https://claude.com/platform/api) for current token rates. If you authenticate with an OAuth token, runs use your Claude subscription instead of API billing.

You can lower both kinds of cost by giving Claude clearer context and by capping how much work each run can do:

* Write specific `@claude` requests so Claude needs fewer turns to finish
* Use issue templates to provide context up front
* Keep your `CLAUDE.md` concise, since Claude reads it on every run
* Set `--max-turns` in `claude_args` to limit iterations
* Set workflow-level timeouts to avoid runaway jobs
* Use GitHub's concurrency controls to limit parallel runs
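
The turn limit, timeout, and concurrency caps can be combined in one job, as in this sketch. The limit values and the concurrency group name are illustrative assumptions, so tune them to your workload.

```yaml theme={null}
jobs:
  claude:
    if: contains(github.event.comment.body, '@claude')
    runs-on: ubuntu-latest
    timeout-minutes: 20 # illustrative value; GitHub cancels the job after this
    concurrency:
      # Hypothetical group name: one running job per issue or PR
      group: claude-${{ github.event.issue.number || github.event.pull_request.number }}
      cancel-in-progress: false # let the running job finish
    permissions:
      contents: write
      pull-requests: write
      issues: write
      id-token: write
    steps:
      - uses: actions/checkout@v6
      - uses: anthropics/claude-code-action@v1
        with:
          anthropic_api_key: ${{ secrets.ANTHROPIC_API_KEY }}
          claude_args: "--max-turns 10" # illustrative turn limit
```

By default, GitHub keeps only one pending job per concurrency group, so a newer request can replace one that is still waiting.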

For usage tracking across your organization, see the [analytics dashboard](/docs/en/analytics) and [monitoring](/docs/en/monitoring-usage). For how usage is measured and billed, see [costs](/docs/en/costs).

## Use a cloud provider

By default, the Claude Code GitHub Action calls the Claude API directly with your API key or OAuth token. To route inference through your own cloud account instead, set the input for your provider and follow [Use Claude Code GitHub Actions with cloud providers](/docs/en/github-actions-cloud-providers):

* **Amazon Bedrock**: `use_bedrock: "true"`
* **Google Cloud's Agent Platform**: `use_vertex: "true"`
* **Microsoft Foundry**: `use_foundry: "true"`

With all three providers, you authenticate through OIDC identity federation instead of a Claude API key, so you store no static cloud credentials in your repository.
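
As a rough sketch for Amazon Bedrock, the job assumes an AWS role through OIDC and then sets `use_bedrock`. The `aws-actions/configure-aws-credentials` and `actions/create-github-app-token` versions and the region are assumptions, and the IAM role and custom GitHub App must already exist. Follow the cloud provider page for the full setup, including model selection.

```yaml theme={null}
jobs:
  claude:
    runs-on: ubuntu-latest
    permissions:
      contents: write
      pull-requests: write
      issues: write
      id-token: write # lets the job request an OIDC token for AWS
    steps:
      - uses: actions/checkout@v6
      # Assumed version: mints a token for the custom GitHub App
      - id: app-token
        uses: actions/create-github-app-token@v2
        with:
          app-id: ${{ secrets.APP_ID }}
          private-key: ${{ secrets.APP_PRIVATE_KEY }}
      # Assumed version and region: exchanges the OIDC token for temporary AWS credentials
      - uses: aws-actions/configure-aws-credentials@v4
        with:
          role-to-assume: ${{ secrets.AWS_ROLE_TO_ASSUME }}
          aws-region: us-west-2
      - uses: anthropics/claude-code-action@v1
        with:
          github_token: ${{ steps.app-token.outputs.token }}
          use_bedrock: "true" # no anthropic_api_key needed
```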

## Troubleshooting

### Claude not responding to @claude commands

* Verify the GitHub App is installed on the repository
* Check that workflows are enabled for the repository
* Ensure your API key or OAuth token is set in repository secrets
* Confirm the comment contains `@claude` as a complete word, not `/claude` or `@claude-bot`
* Confirm the commenting user has write access to the repository. See [Who can trigger runs](#who-can-trigger-runs) for the exceptions

### CI not running on Claude's commits

* GitHub doesn't trigger workflows on commits made with the default `GITHUB_TOKEN`. If you pass `github_token: ${{ secrets.GITHUB_TOKEN }}` to the Claude Code GitHub Action, remove that input so the action authenticates as the Claude GitHub App, or pass a custom app token instead
* Check that your CI workflow's triggers include the events Claude's pushes produce, such as `push` or `pull_request`
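
For comparison, this sketch shows a CI workflow whose triggers cover both events. The `make test` command is a hypothetical stand-in for your own test step.

```yaml theme={null}
name: CI
on:
  push: # no branch filter, so pushes to any branch start a run
  pull_request: # default types: opened, synchronize, reopened
jobs:
  test:
    runs-on: ubuntu-latest
    steps:
      - uses: actions/checkout@v6
      - run: make test # hypothetical test command
```

A `branches` filter under `push` that lists only your default branch skips pushes to the branches Claude works on.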

### Authentication errors

* Confirm the API key or OAuth token is valid by testing it locally with `claude` before debugging the workflow
* For Bedrock, Agent Platform, and Foundry, see the cloud provider page's [troubleshooting section](/docs/en/github-actions-cloud-providers#troubleshooting)

For more solutions, see the Claude Code GitHub Action's [FAQ](https://github.com/anthropics/claude-code-action/blob/main/docs/faq.md).

## Advanced configuration

### Action parameters

These are the most commonly used inputs for the Claude Code GitHub Action. Each maps to a `with:` key in the `anthropics/claude-code-action` step.

| Parameter | Description | Required |
| - | - | - |
| `prompt` | Instructions for Claude, as plain text or a [skill](/docs/en/skills) invocation. When omitted, Claude responds to the [trigger phrase](#interactive-and-automation-modes) instead | No |
| `claude_args` | CLI arguments passed to Claude Code | No |
| `anthropic_api_key` | Claude API key | For the Claude API, unless you use `claude_code_oauth_token` or [workload identity federation](#set-up-for-an-organization). Not needed for Bedrock, Agent Platform, or Foundry. For an [LLM gateway](/docs/en/llm-gateway-connect#github-actions), set the credential in the step's `env` block |
| `claude_code_oauth_token` | OAuth token for authenticating with a Claude subscription, generated with `claude setup-token` | No |
| `github_token` | Token for GitHub operations. When omitted, the Claude Code GitHub Action authenticates as the Claude GitHub App | No |
| `plugin_marketplaces` | Newline-separated list of plugin marketplace Git URLs | No |
| `plugins` | Newline-separated list of plugin names to install before execution | No |
| `settings` | Claude Code settings, as a JSON string or a path to a settings JSON file | No |
| `trigger_phrase` | Trigger phrase Claude responds to. Default: `@claude` | No |
| `use_bedrock` | Use Amazon Bedrock instead of the Claude API | No |
| `use_vertex` | Use Google Cloud's Agent Platform instead of the Claude API | No |
| `use_foundry` | Use Microsoft Foundry instead of the Claude API | No |

For the full input list, see the Claude Code GitHub Action's [configuration reference](https://github.com/anthropics/claude-code-action/blob/main/docs/usage.md#inputs).
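
To show the newline-separated inputs and a custom trigger phrase together, here is a minimal sketch. The `@helper` phrase, the `my-org/my-marketplace` repository, and the `my-plugin@my-marketplace` entry are hypothetical.

```yaml theme={null}
jobs:
  claude:
    # Keep this filter in sync with trigger_phrase below
    if: contains(github.event.comment.body, '@helper')
    runs-on: ubuntu-latest
    permissions:
      contents: write
      pull-requests: write
      issues: write
      id-token: write
    steps:
      - uses: actions/checkout@v6
      - uses: anthropics/claude-code-action@v1
        with:
          anthropic_api_key: ${{ secrets.ANTHROPIC_API_KEY }}
          trigger_phrase: "@helper" # hypothetical phrase
          # One entry per line. The second entry in each list is hypothetical
          plugin_marketplaces: |
            https://github.com/anthropics/claude-plugins-official.git
            https://github.com/my-org/my-marketplace.git
          plugins: |
            code-review@claude-plugins-official
            my-plugin@my-marketplace
```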

### Pass CLI arguments

The `claude_args` parameter accepts any [Claude Code CLI argument](/docs/en/cli-reference):

```yaml theme={null}
claude_args: "--max-turns 5 --model claude-sonnet-5 --mcp-config /path/to/config.json"
```

Common arguments:

* `--max-turns`: limit the number of conversation turns
* `--model`: model to use, for example `claude-sonnet-5`. Without this argument, Claude Code uses the [default model](/docs/en/model-config#default-model-setting) for your account type and for the version that the action installs. That version can be older than the latest release
* `--mcp-config`: path to [MCP configuration](/docs/en/mcp)
* `--allowedTools`: comma-separated list of tools to pre-approve. The `--allowed-tools` alias also works
* `--debug`: enable debug output

To pre-approve built-in tools through settings, add a [`permissions.allow` rule](/docs/en/permissions#permission-rule-syntax) to the `settings` input.
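
For example, this sketch passes the settings as an inline JSON string. It assumes an npm project, and the two commands are illustrative, so check the rule syntax page before adding broader rules.

```yaml theme={null}
steps:
  - uses: anthropics/claude-code-action@v1
    with:
      anthropic_api_key: ${{ secrets.ANTHROPIC_API_KEY }}
      # Illustrative rules that pre-approve two exact npm commands
      settings: |
        {
          "permissions": {
            "allow": ["Bash(npm ci)", "Bash(npm test)"]
          }
        }
```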

## Upgrade from beta

If your workflows still reference `anthropics/claude-code-action@beta`, update them to v1:

1. Change `@beta` to `@v1` in the `uses` line
2. Remove the `mode` input, since the Claude Code GitHub Action now [detects the mode automatically](#interactive-and-automation-modes)
3. Replace `direct_prompt` with `prompt`
4. Move CLI options such as `max_turns` and `model` into `claude_args`. `custom_instructions` has no same-name flag and becomes `--append-system-prompt`
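
The four steps can be sketched on a single action step. The input values, including the `mode` value, are illustrative assumptions. A beta step might look like this:

```yaml theme={null}
- uses: anthropics/claude-code-action@beta
  with:
    anthropic_api_key: ${{ secrets.ANTHROPIC_API_KEY }}
    mode: "agent" # illustrative value
    direct_prompt: "Review this PR for security issues"
    custom_instructions: "Follow our coding standards"
    max_turns: "10"
    model: "claude-sonnet-5"
```

The same step after the upgrade:

```yaml theme={null}
- uses: anthropics/claude-code-action@v1 # step 1
  with:
    anthropic_api_key: ${{ secrets.ANTHROPIC_API_KEY }}
    # Step 2: mode is removed, and the prompt selects automation mode
    prompt: "Review this PR for security issues" # step 3
    # Step 4: CLI options move into claude_args
    claude_args: |
      --max-turns 10
      --model claude-sonnet-5
      --append-system-prompt "Follow our coding standards"
```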

For the full input mapping and before-and-after examples, see the [migration guide](https://github.com/anthropics/claude-code-action/blob/main/docs/migration-guide.md).

## What's next

* [Use Claude Code GitHub Actions with cloud providers](/docs/en/github-actions-cloud-providers): route inference through Amazon Bedrock, Google Cloud's Agent Platform, or Microsoft Foundry
* [Configuration reference](https://github.com/anthropics/claude-code-action/blob/main/docs/usage.md#inputs): the full list of action inputs
* [Examples directory](https://github.com/anthropics/claude-code-action/tree/main/examples): ready-to-use workflows for more scenarios
* [Code Review](/docs/en/code-review): automatic pull request review without maintaining a workflow file