# Use Claude Code GitHub Actions with cloud providers
Source: https://code.claude.com/docs/en/github-actions-cloud-providers

Run Claude Code GitHub Actions through Amazon Bedrock, Google Cloud's Agent Platform, or Microsoft Foundry instead of the Claude API.

[Claude Code GitHub Actions](/docs/en/github-actions) calls the Claude API by default. To route inference through your own cloud account instead, set the Claude Code GitHub Action's provider input and configure your cloud to trust the workflow's OpenID Connect (OIDC) token. The workflow authenticates with that token, so you store no long-lived cloud credential in your repository.

> [!NOTE]
>
> This page builds on the [GitHub Actions setup](/docs/en/github-actions#setup). It assumes you already know the workflow file and the `anthropics/claude-code-action` step, and covers only what a cloud provider changes.

## Choose your provider

The Claude Code GitHub Action supports three providers. The setup steps below are the same for each, apart from the cloud-side configuration and the secrets and workflow steps that depend on it. Use the provider where your organization already has Claude model access, and select it with one input in the `anthropics/claude-code-action` step's `with:` block:

* **Amazon Bedrock**: `use_bedrock: "true"`
* **Google Cloud's Agent Platform**: `use_vertex: "true"`
* **Microsoft Foundry**: `use_foundry: "true"`

The complete workflow examples under [Set up the integration](#set-up-the-integration) already include the input for each provider.
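
As a minimal sketch of where the input goes, the fragment below selects Amazon Bedrock. It assumes that you set only one provider input per step and that an earlier step in the job has already signed in to the cloud provider.

```yaml theme={null}
- uses: anthropics/claude-code-action@v1
  with:
    # Assumption: only one provider input is set per step.
    # Swap in use_vertex or use_foundry for the other providers.
    use_bedrock: "true"
```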

## Prerequisites

Before you start, you need:

* Admin access to the repository where the Claude Code GitHub Action runs, to install a GitHub App and add secrets
* Permission to create identity resources in your cloud account: IAM roles and OIDC identity providers on AWS, Workload Identity Federation resources and service accounts on Google Cloud, or Microsoft Entra applications on Azure
* Claude model access on your provider:
  * **Amazon Bedrock**: access granted to Claude models. Cross-region inference profiles, such as the `us.` model IDs in this page's examples, need access granted in every region of their region group. See [Claude Code on Amazon Bedrock](/docs/en/amazon-bedrock)
  * **Google Cloud's Agent Platform**: a project with the Agent Platform API enabled and access to Claude models. See [Claude Code on Google Cloud's Agent Platform](/docs/en/google-vertex-ai)
  * **Microsoft Foundry**: a Foundry resource with a Claude model deployment. See [Claude Code on Microsoft Foundry](/docs/en/microsoft-foundry)

## Set up the integration

Beyond the prerequisites, you set up four things: a GitHub identity for the Claude Code GitHub Action, the cloud-side trust configuration, the repository secrets, and the workflow file. The steps below walk through each one, then test the result.

**1. Choose a GitHub identity**

The Claude Code GitHub Action pushes commits and posts comments through a GitHub identity. With a cloud provider, you choose the identity:

* **Official [Claude GitHub App](https://github.com/apps/claude)**: install it on the repository, or skip to the next step if it's already installed
* **Custom GitHub App**: create your own app when you want only the three permissions the Claude Code GitHub Action uses rather than the [official app's full set](/docs/en/github-actions#github-app-permissions)
* **GitHub's automatic `GITHUB_TOKEN`**: no app to create or install, but GitHub doesn't trigger your CI workflows on commits made with it

The workflow examples in the fourth step authenticate with a custom app. That step also says what to change for the other two options.

To create a custom app, [register a new GitHub App](https://docs.github.com/en/apps/creating-github-apps/registering-a-github-app/registering-a-github-app) with webhooks disabled, since this integration doesn't use them. Grant it three repository permissions:

* **Contents**: read and write
* **Issues**: read and write
* **Pull requests**: read and write

After registering the app, generate a private key and keep the downloaded `.pem` file. Note the App ID from the app's settings page, then [install the app](https://docs.github.com/en/apps/using-github-apps/installing-your-own-github-app) on the repository where the Claude Code GitHub Action runs. You add the key and the ID as secrets in the third step.
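
If you want the workflow file to record those three permissions too, one option is to request them explicitly when you generate the app token. This is a sketch, assuming the optional `permission-*` inputs of `actions/create-github-app-token`. They are not part of this page's workflow examples, so check the action's README for the version you pin.

```yaml theme={null}
- name: Generate GitHub App token
  id: app-token
  uses: actions/create-github-app-token@v2
  with:
    app-id: ${{ secrets.APP_ID }}
    private-key: ${{ secrets.APP_PRIVATE_KEY }}
    # Assumption: the pinned version supports permission-* inputs.
    # Each one must already be granted to the app installation.
    permission-contents: write
    permission-issues: write
    permission-pull-requests: write
```

With these inputs, the token should stay limited to the three permissions even if someone later grants the app more.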

**2. Configure cloud authentication**

Configure your cloud to trust the OIDC token that GitHub issues to the workflow, so each workflow run gets short-lived cloud credentials. Each tab summarizes what to create and links to the cloud vendor's own guide for the console-level steps.

> [tab] Amazon Bedrock
>
> Create the trust configuration in your AWS account, following the [AWS guide to creating OIDC identity providers](https://docs.aws.amazon.com/IAM/latest/UserGuide/id_roles_providers_create_oidc.html):
>
> * Add a GitHub OIDC identity provider with provider URL `https://token.actions.githubusercontent.com` and audience `sts.amazonaws.com`
> * Create an IAM role trusted by that provider as a web identity, and attach the scoped invocation policy from [IAM configuration](/docs/en/amazon-bedrock#iam-configuration), which grants `bedrock:InvokeModel`, `bedrock:InvokeModelWithResponseStream`, `bedrock:ListInferenceProfiles`, and `bedrock:GetInferenceProfile`, along with two `aws-marketplace` subscription actions
> * Limit the role's trust policy to your repository with a subject condition such as `repo:your-org/your-repo:*`. See [GitHub's OIDC hardening guide](https://docs.github.com/en/actions/deployment/security-hardening-your-deployments/about-security-hardening-with-openid-connect) for the claim format
>
> Note the role's ARN. You add it as a secret in the next step.
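>
> If you manage AWS resources as code, the identity provider and role could look roughly like this CloudFormation sketch. CloudFormation is one option, not a requirement. The logical names (`GitHubOidcProvider`, `ClaudeActionRole`) and both parameters are hypothetical, and the template assumes you already created the invocation policy as a managed policy and that the account has no GitHub OIDC provider yet.
>
> ```yaml theme={null}
> AWSTemplateFormatVersion: "2010-09-09"
>
> Parameters:
>   GitHubRepo:              # Hypothetical parameter, in owner/name form
>     Type: String
>     Default: your-org/your-repo
>   BedrockPolicyArn:        # Hypothetical parameter: ARN of the invocation policy
>     Type: String
>
> Resources:
>   # Assumption: the account has no provider for this URL yet.
>   GitHubOidcProvider:
>     Type: AWS::IAM::OIDCProvider
>     Properties:
>       Url: https://token.actions.githubusercontent.com
>       ClientIdList:
>         - sts.amazonaws.com
>
>   ClaudeActionRole:
>     Type: AWS::IAM::Role
>     Properties:
>       AssumeRolePolicyDocument:
>         Version: "2012-10-17"
>         Statement:
>           - Effect: Allow
>             Principal:
>               Federated: !Ref GitHubOidcProvider   # Resolves to the provider's ARN
>             Action: sts:AssumeRoleWithWebIdentity
>             Condition:
>               StringEquals:
>                 "token.actions.githubusercontent.com:aud": sts.amazonaws.com
>               # StringLike is needed because the subject ends in a wildcard.
>               StringLike:
>                 "token.actions.githubusercontent.com:sub": !Sub "repo:${GitHubRepo}:*"
>       ManagedPolicyArns:
>         - !Ref BedrockPolicyArn
>
> Outputs:
>   RoleArn:
>     Value: !GetAtt ClaudeActionRole.Arn
> ```
>
> Because the template creates IAM resources, deploying it requires the `CAPABILITY_IAM` acknowledgment. The `RoleArn` output is the ARN to store as a secret.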

> [tab] Google Cloud's Agent Platform
>
> Set up the trust configuration in a Google Cloud project dedicated to Claude Code, following the [Workload Identity Federation documentation](https://cloud.google.com/iam/docs/workload-identity-federation):
>
> * Enable the IAM, Resource Manager, Service Account Credentials, Security Token Service, and [Agent Platform](/docs/en/google-vertex-ai#1-enable-agent-platform-api) APIs. Then [request model access](/docs/en/google-vertex-ai#2-request-model-access) in that project
> * Create a Workload Identity Pool with a GitHub OIDC provider whose issuer is `https://token.actions.githubusercontent.com`, and add an attribute condition that limits the pool to your repository
> * Create a dedicated service account with a [custom role](/docs/en/google-vertex-ai#iam-configuration) that has only the `aiplatform.endpoints.predict` permission, and allow the pool to impersonate it
>
> Note the provider's full resource name and the service account's email address. You add them as secrets in the next step.
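>
> As a sketch of the custom role, a definition file could contain only the one permission. The file name `claude-role.yaml`, the title, and the description are hypothetical placeholders.
>
> ```yaml theme={null}
> # claude-role.yaml (hypothetical file name, title, and description)
> title: Claude Code GitHub Action
> description: Allows prediction requests only
> stage: GA
> includedPermissions:
>   - aiplatform.endpoints.predict
> ```
>
> You can pass a file like this to `gcloud iam roles create` with the `--project` and `--file` flags. For the attribute condition, an expression such as `assertion.repository == 'your-org/your-repo'` checks the token's `repository` claim against your repository.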

> [tab] Microsoft Foundry
>
> Create a Microsoft Entra application with a federated credential for your repository, following [Microsoft's guide to authenticating from GitHub Actions](https://learn.microsoft.com/en-us/azure/developer/github/connect-from-azure-openid-connect):
>
> * Register a Microsoft Entra application and add a federated identity credential that trusts tokens GitHub issues to your repository. A user-assigned managed identity works in place of an application. Either one has a client ID, which you note below
> * Assign the application the `Foundry User` role on your Foundry resource. See [Azure RBAC configuration](/docs/en/microsoft-foundry#azure-rbac-configuration) for the other built-in role and custom roles
>
> Note the application's client ID, your tenant ID, and your subscription ID. You add them as secrets in the next step.
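>
> A standard federated identity credential matches the token's subject exactly, and the subject can differ between trigger events. One possible way to keep it stable is to run the job in a GitHub environment. This sketch assumes a hypothetical environment named `claude` and GitHub's default subject format.
>
> ```yaml theme={null}
> jobs:
>   claude-pr:
>     # Hypothetical environment name. Assuming the default subject format,
>     # the token's subject becomes repo:your-org/your-repo:environment:claude
>     environment: claude
>     runs-on: ubuntu-latest
>     # Keep the job's `if` condition and `steps` unchanged.
> ```
>
> You would then use that subject in the federated credential. Any protection rules on the environment, such as required reviewers, also apply to these runs.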

**3. Add repository secrets**

In the repository where the Claude Code GitHub Action runs, add the secrets for your provider, plus the two app secrets if you created a custom GitHub App in the first step. See GitHub's guide to [using secrets in GitHub Actions](https://docs.github.com/en/actions/security-guides/using-secrets-in-github-actions).

| Secret | Needed for | Value |
| - | - | - |
| `AWS_ROLE_TO_ASSUME` | Amazon Bedrock | The ARN of the IAM role |
| `GCP_WORKLOAD_IDENTITY_PROVIDER` | Google Cloud's Agent Platform | The provider's full resource name |
| `GCP_SERVICE_ACCOUNT` | Google Cloud's Agent Platform | The service account's email address |
| `AZURE_CLIENT_ID` | Microsoft Foundry | The client ID of the Entra application or user-assigned managed identity |
| `AZURE_TENANT_ID` | Microsoft Foundry | Your Microsoft Entra tenant ID |
| `AZURE_SUBSCRIPTION_ID` | Microsoft Foundry | Your Azure subscription ID |
| `APP_ID` | Custom GitHub App | The GitHub App's ID |
| `APP_PRIVATE_KEY` | Custom GitHub App | The contents of the `.pem` private key file |
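
GitHub evaluates a missing secret as an empty string, so a mistyped name tends to surface later as a less obvious authentication error. An optional preflight step can catch it early. This sketch assumes Amazon Bedrock with a custom app, and the step name is hypothetical.

```yaml theme={null}
- name: Check required secrets   # Hypothetical step; place it before the credential steps
  shell: bash
  env:
    # Assumption: Bedrock plus a custom app. Swap in your provider's secret names.
    AWS_ROLE_TO_ASSUME: ${{ secrets.AWS_ROLE_TO_ASSUME }}
    APP_ID: ${{ secrets.APP_ID }}
    APP_PRIVATE_KEY: ${{ secrets.APP_PRIVATE_KEY }}
  run: |
    missing=0
    for name in AWS_ROLE_TO_ASSUME APP_ID APP_PRIVATE_KEY; do
      # ${!name} reads the variable whose name is stored in $name.
      if [ -z "${!name}" ]; then
        echo "::error::Secret $name is empty or not set"
        missing=1
      fi
    done
    exit "$missing"
```

The step reports secret names only and never prints their values.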

**4. Create the workflow file**

Create a workflow file for your provider, such as `.github/workflows/claude.yml`. Each example responds to `@claude` mentions, authenticates to GitHub with a custom app, and includes the `id-token: write` permission, which GitHub requires to issue the OIDC token that your cloud provider exchanges for credentials.

If you chose a different GitHub identity in the first step, adjust the example:

* **Official Claude GitHub App**: delete the `Generate GitHub App token` step and the `github_token` line
* **GitHub's automatic `GITHUB_TOKEN`**: delete the `Generate GitHub App token` step and change the `github_token` line to `github_token: ${{ secrets.GITHUB_TOKEN }}`
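
As a rough illustration, the action step would look like one of the following after those changes. The sketch assumes Amazon Bedrock, and you would keep only the variant that matches your identity.

```yaml theme={null}
# Variant A: official Claude GitHub App, so no github_token input.
- uses: anthropics/claude-code-action@v1
  with:
    use_bedrock: "true"   # Assumption: Bedrock is the provider
    claude_args: '--model us.anthropic.claude-sonnet-4-6'

# Variant B: GitHub's automatic token.
- uses: anthropics/claude-code-action@v1
  with:
    github_token: ${{ secrets.GITHUB_TOKEN }}
    use_bedrock: "true"   # Assumption: Bedrock is the provider
    claude_args: '--model us.anthropic.claude-sonnet-4-6'
```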

> [!WARNING]
>
> On public repositories, any user can start this workflow by posting a comment or opening an issue that contains the trigger phrase. The credential steps run before the Claude Code GitHub Action checks the user's write access. As a result, the action rejects unauthorized users only after the workflow has generated an App token and signed in to your cloud provider, which leaves audit-log entries and consumes Actions minutes. To stop those runs early, add a step that verifies the user's write access before the credential steps.
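
One way to write that check is sketched below. It is not the action's own permission logic. It assumes a GitHub-hosted runner with the `gh` CLI preinstalled, and it queries GitHub's REST endpoint for a user's repository permission. The step name and environment variables `ACTOR` and `REPO` are hypothetical.

```yaml theme={null}
- name: Verify write access   # Hypothetical step; make it the job's first step
  shell: bash
  env:
    GH_TOKEN: ${{ github.token }}
    ACTOR: ${{ github.actor }}       # The user who triggered the workflow
    REPO: ${{ github.repository }}
  run: |
    # Assumption: gh is installed. If the API call fails, the step fails too.
    permission=$(gh api "repos/$REPO/collaborators/$ACTOR/permission" --jq '.permission')
    case "$permission" in
      admin|write)
        echo "$ACTOR has $permission access"
        ;;
      *)
        echo "::error::$ACTOR does not have write access"
        exit 1
        ;;
    esac
```

The job still starts and shows as failed for unauthorized users, but it stops before requesting an App token or cloud credentials.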

> [tab] Amazon Bedrock
>
> Replace the `aws-region` value with your own. The credentials step exports it as `AWS_REGION` for the rest of the job.
>
> ```yaml theme={null}
> name: Claude PR Action
>
> permissions:
>   contents: write
>   pull-requests: write
>   issues: write
>   id-token: write
>
> on:
>   issue_comment:
>     types: [created]
>   pull_request_review_comment:
>     types: [created]
>   issues:
>     types: [opened]
>
> jobs:
>   claude-pr:
>     if: |
>       (github.event_name == 'issue_comment' && contains(github.event.comment.body, '@claude')) ||
>       (github.event_name == 'pull_request_review_comment' && contains(github.event.comment.body, '@claude')) ||
>       (github.event_name == 'issues' && (contains(github.event.issue.body, '@claude') || contains(github.event.issue.title, '@claude')))
>     runs-on: ubuntu-latest
>     steps:
>       - name: Checkout repository
>         uses: actions/checkout@v6
>
>       - name: Generate GitHub App token
>         id: app-token
>         uses: actions/create-github-app-token@v2
>         with:
>           app-id: ${{ secrets.APP_ID }}
>           private-key: ${{ secrets.APP_PRIVATE_KEY }}
>
>       - name: Configure AWS Credentials (OIDC)
>         uses: aws-actions/configure-aws-credentials@v4
>         with:
>           role-to-assume: ${{ secrets.AWS_ROLE_TO_ASSUME }}
>           aws-region: us-west-2
>
>       - uses: anthropics/claude-code-action@v1
>         with:
>           github_token: ${{ steps.app-token.outputs.token }}
>           use_bedrock: "true"
>           claude_args: '--model us.anthropic.claude-sonnet-4-6'
> ```
>
> > [!TIP]
> >
> > Bedrock model IDs include a cross-region inference profile prefix such as `us.`. Use the prefix for the region group where you granted model access.

> [tab] Google Cloud's Agent Platform
>
> Replace the `CLOUD_ML_REGION` value with your own. You don't need to hardcode the project ID, because the workflow reads it from the `auth` step's output.
>
> The `auth` step writes a credentials file into the checkout. To keep it out of commits, add `gha-creds-*.json` to the `.gitignore` file on each branch that Claude commits to.
>
> ```yaml theme={null}
> name: Claude PR Action
>
> permissions:
>   contents: write
>   pull-requests: write
>   issues: write
>   id-token: write
>
> on:
>   issue_comment:
>     types: [created]
>   pull_request_review_comment:
>     types: [created]
>   issues:
>     types: [opened]
>
> jobs:
>   claude-pr:
>     if: |
>       (github.event_name == 'issue_comment' && contains(github.event.comment.body, '@claude')) ||
>       (github.event_name == 'pull_request_review_comment' && contains(github.event.comment.body, '@claude')) ||
>       (github.event_name == 'issues' && (contains(github.event.issue.body, '@claude') || contains(github.event.issue.title, '@claude')))
>     runs-on: ubuntu-latest
>     steps:
>       - name: Checkout repository
>         uses: actions/checkout@v6
>
>       - name: Generate GitHub App token
>         id: app-token
>         uses: actions/create-github-app-token@v2
>         with:
>           app-id: ${{ secrets.APP_ID }}
>           private-key: ${{ secrets.APP_PRIVATE_KEY }}
>
>       - name: Authenticate to Google Cloud
>         id: auth
>         uses: google-github-actions/auth@v2
>         with:
>           workload_identity_provider: ${{ secrets.GCP_WORKLOAD_IDENTITY_PROVIDER }}
>           service_account: ${{ secrets.GCP_SERVICE_ACCOUNT }}
>
>       - uses: anthropics/claude-code-action@v1
>         with:
>           github_token: ${{ steps.app-token.outputs.token }}
>           use_vertex: "true"
>           claude_args: '--model claude-sonnet-5'
>         env:
>           ANTHROPIC_VERTEX_PROJECT_ID: ${{ steps.auth.outputs.project_id }}
>           CLOUD_ML_REGION: us-east5
> ```

> [tab] Microsoft Foundry
>
> Replace `your-resource-name` with your Foundry resource name. Claude Code builds the endpoint URL from it. The `azure/login` step signs in with the workflow's OIDC token, and Claude Code picks up the credentials through the Azure [default credential chain](https://learn.microsoft.com/en-us/azure/developer/javascript/sdk/authentication/credential-chains#defaultazurecredential-overview).
>
> ```yaml theme={null}
> name: Claude PR Action
>
> permissions:
>   contents: write
>   pull-requests: write
>   issues: write
>   id-token: write
>
> on:
>   issue_comment:
>     types: [created]
>   pull_request_review_comment:
>     types: [created]
>   issues:
>     types: [opened]
>
> jobs:
>   claude-pr:
>     if: |
>       (github.event_name == 'issue_comment' && contains(github.event.comment.body, '@claude')) ||
>       (github.event_name == 'pull_request_review_comment' && contains(github.event.comment.body, '@claude')) ||
>       (github.event_name == 'issues' && (contains(github.event.issue.body, '@claude') || contains(github.event.issue.title, '@claude')))
>     runs-on: ubuntu-latest
>     steps:
>       - name: Checkout repository
>         uses: actions/checkout@v6
>
>       - name: Generate GitHub App token
>         id: app-token
>         uses: actions/create-github-app-token@v2
>         with:
>           app-id: ${{ secrets.APP_ID }}
>           private-key: ${{ secrets.APP_PRIVATE_KEY }}
>
>       - name: Authenticate to Azure
>         uses: azure/login@v2
>         with:
>           client-id: ${{ secrets.AZURE_CLIENT_ID }}
>           tenant-id: ${{ secrets.AZURE_TENANT_ID }}
>           subscription-id: ${{ secrets.AZURE_SUBSCRIPTION_ID }}
>
>       - uses: anthropics/claude-code-action@v1
>         with:
>           github_token: ${{ steps.app-token.outputs.token }}
>           use_foundry: "true"
>           claude_args: '--model claude-sonnet-5'
>         env:
>           ANTHROPIC_FOUNDRY_RESOURCE: your-resource-name
> ```
>
> > [!TIP]
> >
> > Use a model ID that matches a Claude deployment in your Foundry resource. See [Claude Code on Microsoft Foundry](/docs/en/microsoft-foundry#4-pin-model-versions) for model configuration and version pinning.

With any provider, you can bound run length and cost by adding `--max-turns` to `claude_args`. See [Manage costs](/docs/en/github-actions#manage-costs).
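
For example, a sketch of the Bedrock step with a turn limit might look like this. The values `10` and `20` are placeholders to tune for your workload, and `timeout-minutes` is a standard GitHub Actions setting added here as an optional wall-clock limit.

```yaml theme={null}
- uses: anthropics/claude-code-action@v1
  timeout-minutes: 20   # Placeholder value: GitHub stops the step after this long
  with:
    github_token: ${{ steps.app-token.outputs.token }}
    use_bedrock: "true"
    # Placeholder value: --max-turns 10 caps the number of turns in a run
    claude_args: '--model us.anthropic.claude-sonnet-4-6 --max-turns 10'
```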

**5. Test the setup**

Mention `@claude` in an issue or PR comment, then watch the run in the repository's Actions tab. Claude replies in a comment on the same issue or PR.

## Troubleshooting

A failing run usually breaks in one of two places:

* **Authentication errors**: usually an OIDC misconfiguration. Check that the workflow includes the `id-token: write` permission, that the trust configuration's repository condition matches your repository exactly, and that the secret names in your workflow match the ones you added
* **Trigger and CI problems**: these behave the same as when the Claude Code GitHub Action calls the Claude API. See the main page's [troubleshooting section](/docs/en/github-actions#troubleshooting) and the Claude Code GitHub Action's [FAQ](https://github.com/anthropics/claude-code-action/blob/main/docs/faq.md)
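
When an authentication error points to the repository condition, it can help to see the claims GitHub actually puts in the token. This temporary debugging step is a sketch that runs on `actions/github-script@v8` and uses the AWS audience as an example. The step name is hypothetical.

```yaml theme={null}
- name: Print OIDC claims   # Hypothetical debugging step; remove it when done
  uses: actions/github-script@v8
  with:
    script: |
      // Requires the id-token: write permission.
      // Assumption: AWS audience. Other providers expect a different value.
      const token = await core.getIDToken('sts.amazonaws.com');
      core.setSecret(token); // Mask the raw token in logs
      // A JWT is header.payload.signature; decode only the payload.
      const payload = Buffer.from(token.split('.')[1], 'base64url').toString();
      const claims = JSON.parse(payload);
      core.info(`sub: ${claims.sub}`);
      core.info(`aud: ${claims.aud}`);
      core.info(`repository: ${claims.repository}`);
```

Compare the printed `sub` and `repository` values with the condition in your trust configuration.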

## What's next

* [Claude Code GitHub Actions](/docs/en/github-actions) for examples, parameters, and best practices
* [Claude Code on Amazon Bedrock](/docs/en/amazon-bedrock) for Bedrock model IDs and regions
* [Claude Code on Google Cloud's Agent Platform](/docs/en/google-vertex-ai) for Agent Platform model IDs and regions
* [Claude Code on Microsoft Foundry](/docs/en/microsoft-foundry) for Foundry model and endpoint configuration