# Claude Code with GitHub Enterprise Server
Source: https://code.claude.com/docs/en/github-enterprise-server

Connect Claude Code to your self-hosted GitHub Enterprise Server instance for cloud sessions, code review, and plugin marketplaces.

> [!NOTE]
>
> GitHub Enterprise Server support is available for Team and Enterprise plans.

GitHub Enterprise Server (GHES) support lets your organization use Claude Code with repositories hosted on your self-managed GitHub instance instead of github.com. Once an Owner connects your GHES instance, developers can run cloud sessions and get automated code reviews without any per-repository configuration. Plugin marketplaces hosted on your instance are also supported; credential requirements vary by surface, as described in [Plugin marketplaces on GHES](#plugin-marketplaces-on-ghes).

For repositories on github.com, see [Use Claude Code in the cloud](/docs/en/claude-code-on-the-web) and [Code Review](/docs/en/code-review). To run Claude in your own CI infrastructure, see [GitHub Actions](/docs/en/github-actions). To run cloud sessions on GitHub Enterprise Cloud with data residency, have an Owner follow the [admin setup](#admin-setup) and enter your enterprise's hostname, such as `acme.ghe.com`.

## What works with GitHub Enterprise Server

The table below shows which Claude Code features support GHES and any differences from github.com behavior.

| Feature | GHES support | Notes |
| :- | :- | :- |
| Cloud sessions | ✅ Supported | An Owner connects the GHES instance once; developers use `claude --cloud` or [claude.ai/code](https://claude.ai/code) |
| Code Review | ✅ Supported | Same automated PR reviews as github.com |
| Claude Security | ✅ Supported | Available in public beta for Enterprise plans at [claude.ai/security](https://claude.ai/security) |
| Teleport sessions | ✅ Supported | Move sessions between cloud and terminal with `--teleport` |
| Plugin marketplaces | ✅ Supported | Credential requirements differ by surface. See [Plugin marketplaces on GHES](#plugin-marketplaces-on-ghes) |
| Contribution metrics | ❌ Not supported | Requires repositories hosted on github.com. The [analytics dashboard](/docs/en/analytics) still shows usage metrics for work in GHES repositories |
| GitHub Actions | ✅ Supported | Requires manual workflow setup; `/install-github-app` is github.com only |
| GitHub MCP server | ❌ Not supported | The GitHub MCP server does not work with GHES instances |

## Admin setup

An Owner connects your GHES instance to Claude Code once. You need the Owner or Primary Owner role in your Claude organization and permission to create GitHub Apps on your GHES instance.

The guided setup generates a GitHub App manifest and redirects you to your GHES instance to create the app in one click. If your environment blocks the redirect flow, an [alternative manual setup](#manual-setup) is available.

**1. Open Git providers settings**

Go to [**Organization settings > Git providers**](https://claude.ai/admin-settings/source-control#github-enterprise) and find the GitHub Enterprise section.

**2. Start the guided setup**

Click **Connect**, or **Add instance** if an instance is already connected, then select **Set up automatically**. Enter a display name of up to 20 characters for the connection and your GHES hostname, for example `github.example.com`. If your GHES instance uses a self-signed or private certificate authority, paste the CA certificate in the optional field.

**3. Create the GitHub App**

Click **Continue to GitHub Enterprise**. Your browser redirects to your GHES instance with a pre-filled app manifest. Review the configuration and click **Create GitHub App**. GHES redirects you back to Claude with the app credentials stored automatically.

**4. Install the app on your repositories**

From the GitHub App page on your GHES instance, install the app on the repositories or organizations you want Claude to access. You can start with a subset and add more later.

**5. Enable Code Review**

Go to [**Organization settings > Claude Ship**](https://claude.ai/admin-settings/claude-ship#code-review) and enable [Code Review](/docs/en/code-review-setup) for your GHES repositories using the same configuration as github.com.
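Before starting the guided setup, you can check the values that step 2 asks for. This is a minimal sketch: the helper names are hypothetical, and it assumes the form expects a bare hostname like `github.example.com` and that your instance serves HTTPS on the default port.

```bash
# Hypothetical helpers for pre-checking the guided setup form values.

# Succeeds when the display name is 1 to 20 characters long.
valid_display_name() {
  [ "${#1}" -ge 1 ] && [ "${#1}" -le 20 ]
}

# Succeeds for a bare hostname (assumption: no scheme, user, port, or path).
valid_hostname() {
  printf '%s\n' "$1" | grep -Eq '^[A-Za-z0-9]([A-Za-z0-9.-]*[A-Za-z0-9])?$'
}

# Succeeds when curl completes an HTTPS request to host $2, verifying the
# server certificate against the CA file $1.
ca_verifies_host() {
  curl --silent --show-error --output /dev/null --max-time 10 \
    --cacert "$1" "https://$2/"
}
```

For example, if `ca_verifies_host ca.pem github.example.com` reports a certificate error, `ca.pem` (a hypothetical file name) is probably not the certificate to paste into the optional field.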

### GitHub App permissions

The manifest configures the GitHub App with the permissions and webhook events below, which together cover cloud sessions, Code Review, Claude Security, and plugin marketplaces:

| Permission | Access | Used for |
| :- | :- | :- |
| Contents | Read and write | Cloning repositories and pushing branches |
| Pull requests | Read and write | Creating PRs and posting review comments |
| Issues | Read and write | Responding to issue mentions |
| Checks | Read and write | Posting Code Review check runs |
| Actions | Read | Reading CI status for auto-fix |
| Commit statuses | Read | Reading CI status from providers that report commit statuses instead of check runs |
| Repository hooks | Read and write | Creating a webhook on a plugin marketplace repository when **Sync automatically** is turned on for that marketplace on the [**Marketplaces** tab or page in claude.ai's **Organization settings**](https://claude.ai/admin-settings/skills?tab=marketplaces) |
| Merge queues | Read | Reading the commits in a merge queue and receiving `merge_group` events |
| Metadata | Read | Required by GitHub for all apps |
| Organization members | Read | Matching the permissions of the Claude GitHub App on github.com, which uses this permission to check a connecting user's organization role when linking an installation |

The app created by the guided setup subscribes to the `pull_request`, `issue_comment`, `pull_request_review_comment`, `pull_request_review`, `pull_request_review_thread`, `push`, `check_run`, `check_suite`, `status`, `merge_group`, and `release` events. If your GHES instance doesn't offer the Merge queues permission or the `merge_group` event, create the app with the [manual setup](#manual-setup) and omit both. Cloud sessions, Code Review, Claude Security, and plugin marketplaces work without them.
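The permissions and events above can be written out in GitHub App manifest form as a checklist. This sketch is not the manifest Claude generates: the function name is hypothetical, and the mapping from the table's labels to permission keys (such as `statuses`, `merge_queues`, and `members`) is an assumption to confirm against the documentation for your GHES version.

```bash
# Hypothetical helper: prints the permissions and events as a JSON fragment.
# Pass "no-merge-queue" to omit the Merge queues permission and merge_group event.
ghes_manifest_fragment() {
  mq_permission='"merge_queues": "read",'
  mq_event='"merge_group",'
  if [ "${1:-}" = "no-merge-queue" ]; then
    mq_permission=''
    mq_event=''
  fi
  # Assumption: these keys correspond to the labels in the permissions table,
  # and "write" stands for "Read and write".
  cat <<EOF
{
  "default_permissions": {
    "contents": "write",
    "pull_requests": "write",
    "issues": "write",
    "checks": "write",
    "actions": "read",
    "statuses": "read",
    "repository_hooks": "write",
    $mq_permission
    "metadata": "read",
    "members": "read"
  },
  "default_events": [
    "pull_request", "issue_comment", "pull_request_review_comment",
    "pull_request_review", "pull_request_review_thread", "push",
    "check_run", "check_suite", "status", $mq_event "release"
  ]
}
EOF
}
```

Running `ghes_manifest_fragment no-merge-queue` prints the reduced set for instances without merge queue support.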

### Update an existing app

If your GitHub App is missing any of the [permissions or events](#github-app-permissions), add them in the app's settings on your GHES instance. GitHub then asks an owner of each installation to approve the new permissions, and the installation keeps its old permissions until they do.
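To find out which events an existing app lacks, you can compare its subscriptions against the expected list. This is a minimal sketch, assuming the `gh` CLI is authenticated to your GHES host and your account can read the app through the `apps/{app_slug}` REST endpoint. Both function names are hypothetical.

```bash
# Hypothetical helper: prints the app's subscribed events, one per line.
# $1 is the GHES hostname and $2 is the app's slug.
# Assumption: your account can read this app through the REST API.
app_events() {
  gh api --hostname "$1" "apps/$2" --jq '.events[]'
}

# Hypothetical helper: reads event names from stdin and prints each expected
# event that is absent.
missing_events() {
  actual=$(cat)
  for event in pull_request issue_comment pull_request_review_comment \
    pull_request_review pull_request_review_thread push check_run \
    check_suite status merge_group release; do
    # -x matches whole lines, so pull_request_review doesn't count as pull_request.
    printf '%s\n' "$actual" | grep -Fxq "$event" || printf '%s\n' "$event"
  done
}
```

For example, `app_events github.example.com my-claude-app | missing_events` (with a hypothetical slug) prints nothing when every event is present. If the API call fails, every event is reported as missing, so check for a `gh` error first.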

### Manual setup

If the guided redirect flow is blocked by your network configuration, click **Connect** or **Add instance**, then select **Add manually** instead of **Set up automatically**. Create a GitHub App on your GHES instance with the [permissions and events above](#github-app-permissions), then enter the connection details in the form:

* A display name
* Your GHES hostname and optional port
* The app's ID, client ID, client secret, webhook secret, and private key
* Optionally, a custom CA certificate and read replica hostnames

Claude generates the app's webhook URL when you save the connection. After you click **Add configuration**, open the connection's **More options** menu, select **Copy webhook URL**, and paste the URL into the app's webhook settings on your GHES instance. Use the same webhook secret you entered in the form.
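Because the webhook secret has to match in both places, it helps to generate it once and copy it from a single source. This is a minimal sketch with hypothetical helper names; the 32-byte length is an arbitrary choice, and it assumes the app's private key is a PEM file.

```bash
# Hypothetical helper: prints 32 random bytes as 64 hex characters.
# The length is an illustrative choice, not a documented requirement.
new_webhook_secret() {
  od -An -v -N32 -tx1 /dev/urandom | tr -d ' \n'
}

# Hypothetical helper: succeeds when file $1 has a PEM private key header.
# This catches pasting the wrong file; it doesn't validate the key itself.
looks_like_private_key() {
  grep -Eq '^-----BEGIN (RSA )?PRIVATE KEY-----' "$1"
}
```

For example, `(umask 077 && new_webhook_secret > webhook-secret.txt)` writes the secret to a new file that only you can read, and you paste its contents into both the GHES app settings and the form.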

### Network requirements

For Anthropic-hosted sessions, your GHES instance must be reachable from Anthropic infrastructure so Claude can clone repositories and post review comments. If your GHES instance is behind a firewall, allowlist Anthropic's [outbound IP addresses](https://platform.claude.com/docs/en/api/ip-addresses#outbound-ip-addresses).

By default, sessions in a [self-hosted environment](/docs/en/self-hosted-environments-deploy#configure-git) clone from inside your network instead. Hosted pre-session flows, such as the repository picker, run on Anthropic's side before a session starts, so keep your GHES instance reachable from Anthropic infrastructure for self-hosted sessions too.
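The allowlisting step can be sketched as turning the published address list into firewall rules. This example assumes a Linux host running `iptables` that accepts traffic for GHES (for example, a reverse proxy), IPv4 ranges, and HTTPS on port 443. The function name is hypothetical, and it only prints the rules so you can review them.

```bash
# Hypothetical helper: reads one IPv4 address or CIDR per line from stdin and
# prints an iptables rule for each. $1 is the port (assumption: 443 by default).
allowlist_rules() {
  port="${1:-443}"
  while IFS= read -r cidr || [ -n "$cidr" ]; do
    # Skip blank lines and comments.
    case "$cidr" in ''|'#'*) continue ;; esac
    printf 'iptables -A INPUT -p tcp -s %s --dport %s -j ACCEPT\n' "$cidr" "$port"
  done
}

# 203.0.113.0/24 is a documentation placeholder, not an Anthropic address.
printf '%s\n' '# placeholder range' '203.0.113.0/24' | allowlist_rules
# prints: iptables -A INPUT -p tcp -s 203.0.113.0/24 --dport 443 -j ACCEPT
```

Replace the placeholder with every range from the outbound IP addresses page, and translate the rule to your own firewall or cloud security group format if you don't use `iptables`.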

## Developer workflow

Claude Code detects your GHES hostname automatically from the git remote in your working directory.

Clone a repository from your GHES instance, replacing `github.example.com` and the repository path with your GHES hostname and repository:

```bash
git clone git@github.example.com:platform/api-service.git
cd api-service
```

Then start a cloud session. Claude routes the session through the instance your organization configured for the host in your git remote:

```bash
claude --cloud "Add retry logic to the payment webhook handler"
```

The session clones your repository from GHES and pushes changes back to a branch. Monitor progress at [claude.ai/code](https://claude.ai/code). See [Use Claude Code in the cloud](/docs/en/claude-code-on-the-web) for the full cloud session workflow including diff review, auto-fix, and cloud scheduled tasks.
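Since routing depends on the hostname in your git remote, it can help to see what that hostname is. This sketch approximates the detection rather than reproducing Claude Code's own logic; the function name is hypothetical, and it assumes the relevant remote is `origin`.

```bash
# Hypothetical helper: prints the hostname from a git remote URL.
remote_host() {
  case "$1" in
    # URL form, such as https://host/owner/repo.git or ssh://git@host:22/...
    *://*) rest=${1#*://}; rest=${rest%%/*} ;;
    # scp-like form, such as git@host:owner/repo.git
    *) rest=${1%%:*} ;;
  esac
  rest=${rest##*@}              # drop any user or credentials
  printf '%s\n' "${rest%%:*}"   # drop any port
}

remote_host git@github.example.com:platform/api-service.git
# prints: github.example.com
```

In a checkout, run `remote_host "$(git remote get-url origin)"`. The result should match the hostname registered in **Organization settings > Git providers**.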

### Teleport sessions to your terminal

Pull a cloud session into your local terminal with `claude --teleport`. Teleport verifies you're in a checkout of the same GHES repository before loading the session history. See [teleport requirements](/docs/en/claude-code-on-the-web#teleport-requirements) for details.
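The same-repository check can be sketched by reducing SSH and HTTPS remotes to a common `host/owner/repo` form. This is an illustration under assumptions, not how Teleport performs the check: both function names are hypothetical, and it only looks at the `origin` remote.

```bash
# Hypothetical helper: reduces a remote URL to host/owner/repo.
normalize_remote() {
  printf '%s\n' "$1" | sed -E \
    -e 's#^[a-z+]+://([^@/]+@)?([^:/]+)(:[0-9]+)?/#\2/#' \
    -e 's#^[^@/]+@([^:/]+):#\1/#' \
    -e 's#\.git$##'
}

# Hypothetical wrapper: runs claude --teleport only when origin matches $1.
teleport_from() {
  current=$(git remote get-url origin) || return 1
  if [ "$(normalize_remote "$current")" != "$1" ]; then
    printf 'origin is %s, expected %s\n' "$current" "$1" >&2
    return 1
  fi
  claude --teleport
}
```

For example, `teleport_from github.example.com/platform/api-service` proceeds whether the checkout was cloned over SSH or HTTPS.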

## Plugin marketplaces on GHES

Host plugin marketplaces on your GHES instance to distribute internal tooling across your organization. The marketplace structure is identical to that of github.com-hosted marketplaces, but the installation method and required credentials depend on where you add the marketplace:

| Surface | How installation works | What each user needs |
| :- | :- | :- |
| Claude Code CLI and desktop | Claude Code clones the marketplace repository using the machine's existing git credentials | Git access to your GHES host from their machine |
| Managed settings (`extraKnownMarketplaces`) | Claude Code registers the entry and clones the repository using the machine's existing git credentials | Git access to your GHES host from their machine |
| claude.ai organization plugin settings | Anthropic's backend fetches and syncs the repository using the GitHub App from [admin setup](#admin-setup) | Nothing per user once added |
| claude.ai user settings | Anthropic's backend fetches the repository using the submitting user's GitHub Enterprise connection | Their own GitHub Enterprise account [connected to Claude](#marketplace-add-on-claude-ai-fails-with-a-github-access-error) |
| Cloud sessions | Cloud sessions clone marketplaces inside the session sandbox. The sandbox can reach your GHES instance only when the session's repository is on that same instance, and its git credentials are scoped to the session's repositories | Not reliable for GHES-hosted marketplaces: a marketplace on a different host than the session's repository is unreachable, and even same-instance installs can fail. Use the CLI, managed settings, or claude.ai instead |

To add a GHES marketplace in the claude.ai organization plugin settings, you need the following:

* The Owner role in your Claude organization, or a Claude Enterprise [custom role](https://support.claude.com/en/articles/13930452-manage-custom-roles-on-enterprise-plans) whose **Libraries** permission is **Can manage**
* Your own GitHub Enterprise account [connected to Claude](#marketplace-add-on-claude-ai-fails-with-a-github-access-error), with read access to the marketplace repository
* The [GitHub App](#admin-setup) installed on the marketplace repository

When you add the marketplace, select your GHES instance as the source.

### Add a GHES marketplace

The `owner/repo` shorthand always resolves to github.com. For GHES-hosted marketplaces, use the full git URL, replacing `github.example.com` and the repository path with your own. Run the command inside a Claude Code session. HTTPS URLs are recommended:

```bash
/plugin marketplace add https://github.example.com/platform/claude-plugins.git
```

SSH URLs work if the machine already trusts your GHES host:

```bash
/plugin marketplace add git@github.example.com:platform/claude-plugins.git
```

Claude Code runs git non-interactively and rejects SSH connections to hosts that are not in the machine's `known_hosts` file. An HTTPS URL with a git credential helper avoids the `known_hosts` requirement.
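The choice between the two URL forms can be sketched as a small helper that defaults to HTTPS and returns an SSH URL only when the host is already trusted. The function names are hypothetical, and it assumes OpenSSH with the default `~/.ssh/known_hosts` file.

```bash
# Hypothetical helper: succeeds when $1 has an entry in ~/.ssh/known_hosts.
host_is_known() {
  ssh-keygen -F "$1" >/dev/null 2>&1
}

# Hypothetical helper: prints a marketplace URL for host $1 and repository $2.
# Pass "ssh" as $3 to request SSH; it falls back to HTTPS for unknown hosts.
marketplace_url() {
  if [ "${3:-}" = "ssh" ] && host_is_known "$1"; then
    printf 'git@%s:%s.git\n' "$1" "$2"
  else
    printf 'https://%s/%s.git\n' "$1" "$2"
  fi
}

marketplace_url github.example.com platform/claude-plugins
# prints: https://github.example.com/platform/claude-plugins.git
```

Pass the printed URL to `/plugin marketplace add`.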

See [Create and distribute a plugin marketplace](/docs/en/plugins/create-marketplace) for the full guide to building marketplaces.

### Pre-register GHES marketplaces with managed settings

To give developers a GHES marketplace without manual setup, add it to the [`extraKnownMarketplaces` setting](/docs/en/settings-reference#extraknownmarketplaces) in [managed settings](/docs/en/managed-settings#delivery-mechanisms). Use a full git URL, because the `owner/repo` shorthand resolves to github.com. Prefer HTTPS, because SSH clones fail on machines that don't already trust your GHES host key.

This example registers a marketplace named `internal-tools`:

```json
{
  "extraKnownMarketplaces": {
    "internal-tools": {
      "source": {
        "source": "git",
        "url": "https://github.example.com/platform/claude-plugins.git"
      }
    }
  }
}
```

Claude Code clones the repository with each machine's existing git credentials. If a machine lacks credentials, the clone fails without prompting for them, and the `/plugin` **Errors** tab shows why.
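Before rolling out the setting, you can test whether a machine can reach the repository without being prompted. This is a minimal sketch that approximates a non-interactive clone with `git ls-remote`; the function name is hypothetical, and the exact options Claude Code passes to git may differ.

```bash
# Hypothetical helper: reports whether git can read repository $1 without
# prompting in the terminal.
check_marketplace_access() {
  # GIT_TERMINAL_PROMPT=0 disables git's terminal credential prompt, and
  # BatchMode=yes disables SSH password and host key prompts.
  if GIT_TERMINAL_PROMPT=0 GIT_SSH_COMMAND='ssh -o BatchMode=yes' \
    git ls-remote "$1" HEAD >/dev/null; then
    printf 'ok: %s\n' "$1"
  else
    printf 'no unattended access: %s\n' "$1"
    return 1
  fi
}
```

For example, run `check_marketplace_access https://github.example.com/platform/claude-plugins.git`. On machines where `gh` is already signed in to your GHES host, `gh auth setup-git --hostname github.example.com` is one way to configure a credential helper.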

### Allowlist GHES marketplaces in managed settings

If your organization uses [managed settings](/docs/en/settings) to restrict which marketplaces developers can add, use the `hostPattern` source type to allow all marketplaces from your GHES instance without enumerating each repository. See [Delivery mechanisms](/docs/en/managed-settings#delivery-mechanisms) for file locations on each platform. Add the JSON to your `managed-settings.json` file or equivalent MDM policy:

```json
{
  "strictKnownMarketplaces": [
    {
      "source": "hostPattern",
      "hostPattern": "^github\\.example\\.com$"
    }
  ]
}
```

See the [strictKnownMarketplaces](/docs/en/settings-reference#strictknownmarketplaces) and [extraKnownMarketplaces](/docs/en/settings-reference#extraknownmarketplaces) settings reference for the complete schema.
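To see why the `hostPattern` value escapes its dots and is anchored, you can try it against a few hostnames before deploying it. This sketch assumes the pattern is matched against the hostname alone and uses `grep -E` as a stand-in for Claude Code's regex engine; the function name and lookalike hosts are hypothetical.

```bash
# JSON's "\\." decodes to "\." in the actual regular expression.
host_pattern='^github\.example\.com$'

# Hypothetical helper: succeeds when hostname $1 matches the pattern.
host_allowed() {
  printf '%s\n' "$1" | grep -Eq "$host_pattern"
}

for host in github.example.com githubXexample.com github.example.com.evil.test; do
  if host_allowed "$host"; then
    printf 'allowed: %s\n' "$host"
  else
    printf 'blocked: %s\n' "$host"
  fi
done
# allowed: github.example.com
# blocked: githubXexample.com
# blocked: github.example.com.evil.test
```

An unescaped `.` would match any character and allow the second host, and dropping the `$` anchor would allow the third.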

## Limitations

A few features behave differently on GHES than on github.com. The [feature table](#what-works-with-github-enterprise-server) summarizes support; this section covers the workarounds.

* **`/install-github-app` command**: follow the [admin setup](#admin-setup) flow on claude.ai instead. If you also want GitHub Actions workflows on GHES, adapt the [example workflow](https://github.com/anthropics/claude-code-action/blob/main/examples/claude.yml) manually.
* **GitHub MCP server**: in a session on your own machine, use the `gh` CLI configured for your GHES host instead. Run `gh auth login --hostname github.example.com` to authenticate. Claude can then run `gh` commands in that session.
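For the `gh` workaround, commands run outside a GHES checkout may default to github.com. A minimal sketch that pins the host through the `GH_HOST` environment variable, where the wrapper names and the `GHES_HOST` variable are hypothetical:

```bash
# Hypothetical variable: your GHES hostname.
GHES_HOST="${GHES_HOST:-github.example.com}"

# Hypothetical wrapper: runs gh with the GHES host as its default hostname.
ghes_gh() {
  GH_HOST="$GHES_HOST" gh "$@"
}

# Hypothetical helper: shows gh's authentication status for the GHES host.
ghes_auth_status() {
  gh auth status --hostname "$GHES_HOST"
}
```

For example, `ghes_gh pr list --repo platform/api-service` lists open pull requests on your instance.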

## Troubleshooting

These fixes cover failed clones, marketplace adds, connections, and session starts on GHES.

### Cloud session fails to clone repository

If a cloud session stops with "Authentication failed while accessing the repository", you may not have connected your own GitHub Enterprise account. Connect it from the repository picker on [claude.ai/code](https://claude.ai/code), then start a new session.

If `claude --cloud` fails with a clone error, ask an Owner of your Claude organization to confirm the following:

* [Admin setup](#admin-setup) is complete, and its GitHub App is installed on the repository you're working in
* The hostname in [**Organization settings > Git providers**](https://claude.ai/admin-settings/source-control#github-enterprise) matches the hostname in your git remote

### Marketplace add fails with a policy error

If `/plugin marketplace add` is blocked for your GHES URL, your organization has restricted marketplace sources. Ask your admin to add a `hostPattern` entry for your GHES hostname in [managed settings](#allowlist-ghes-marketplaces-in-managed-settings).

### Marketplace add on claude.ai fails with a GitHub access error

If adding a GHES marketplace from your user settings fails with a generic error like "Marketplace couldn't be added", check your GitHub Enterprise connection first. This error appears when your own GitHub Enterprise account is not connected to Claude, even if your organization's GHES instance is configured and other users are connected. The dialog does not link to the GitHub Enterprise connect flow, and the "Connect to GitHub" option on the Browse tab signs in to github.com, which does not grant access to GHES repositories.

Connect your GitHub Enterprise account in one of these places, then add the marketplace again:

* **Repository picker**: on [claude.ai/code](https://claude.ai/code), open the repository picker and select the connect option for your GHES instance.
* **Git providers page**: if you're an Owner, go to the GitHub section of [**Organization settings > Git providers**](https://claude.ai/admin-settings/source-control) and click the **Connect** or **Add organization** button. Select the GHES hostname in the **GitHub instance** dropdown, then click the **Connect** button.

To use the marketplace without connecting your own account, ask an Owner to add it in the [organization plugin settings](#plugin-marketplaces-on-ghes).

On other claude.ai surfaces, a "Repository not found. If it's private, GitHub access is required" error on a GHES marketplace usually indicates the same missing connection. Connect your GitHub Enterprise account through one of the paths above, then try again.

### GHES instance not reachable

If reviews or Anthropic-hosted cloud sessions time out, confirm your firewall allows inbound connections to your GHES instance from Anthropic's [outbound IP addresses](https://platform.claude.com/docs/en/api/ip-addresses#outbound-ip-addresses).

If a session in a [self-hosted environment](/docs/en/self-hosted-environments) can't clone, check that its runner can reach your GHES instance. For the repository picker and other hosted pre-session flows, see [Network requirements](#network-requirements).
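To check the runner's path to GHES, you can probe the instance from the runner and use curl's exit code to narrow down the failure. This is a minimal sketch, assuming HTTPS on the default port; the function name is hypothetical. It tests only the machine it runs on, so it says nothing about reachability from Anthropic infrastructure.

```bash
# Hypothetical helper: probes https://$1/ and describes curl's exit code.
probe_ghes() {
  rc=0
  curl --silent --output /dev/null --max-time 10 "https://$1/" || rc=$?
  case "$rc" in
    0)     echo "reachable" ;;
    6)     echo "DNS lookup failed" ;;
    7)     echo "connection failed" ;;
    28)    echo "timed out (possibly a firewall dropping traffic)" ;;
    35|60) echo "TLS error (check the CA certificate)" ;;
    *)     echo "curl exited with code $rc" ;;
  esac
  return "$rc"
}
```

For example, run `probe_ghes github.example.com` on the runner. A `reachable` result points toward credentials or repository access rather than the network.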

### Connection test passes but a second test fails

When you test your GHES connection, you may see one of these messages about a second test, which connects the way Anthropic-hosted cloud sessions do:

* **`Connection test passed, but a second test failed.`**: if your instance is behind a firewall, allow all of Anthropic's [outbound IP addresses](https://platform.claude.com/docs/en/api/ip-addresses#outbound-ip-addresses), because the second test can use different addresses than the first
* **`Connection test passed, but a second test could not run.`**: try again in a few minutes

To test again, open the connection's **More options** menu in [**Organization settings > Git providers**](https://claude.ai/admin-settings/source-control#github-enterprise) and select **Test connection**.

### Session start fails with `Unable to get organization UUID`

Claude Code couldn't read a claude.ai organization from your credentials. Sign in with `/login` using an account in your Team or Enterprise organization, since GitHub Enterprise Server support is limited to those plans. See [Unable to get organization UUID](/docs/en/claude-code-on-the-web#unable-to-get-organization-uuid) for the causes and the other messages this state produces.

## Related resources

These pages cover the features referenced throughout this guide in more depth:

* [Use Claude Code in the cloud](/docs/en/claude-code-on-the-web): run Claude Code sessions on cloud infrastructure
* [Code Review](/docs/en/code-review): automated PR reviews
* [Plugin marketplaces](/docs/en/plugins/host-marketplace): build and distribute plugin catalogs
* [Analytics](/docs/en/analytics): track Claude Code usage across your organization
* [Managed settings](/docs/en/managed-settings): organization-wide policy configuration
* [Network configuration](/docs/en/network-config): firewall and IP allowlist requirements