# Claude Code GitLab CI/CD
Source: https://code.claude.com/docs/en/gitlab-ci-cd

Learn about integrating Claude Code into your development workflow with GitLab CI/CD

> [!NOTE]
>
> Claude Code for GitLab CI/CD is currently in beta. Features and functionality may evolve as we refine the experience.
>
> This integration is maintained by GitLab. For support, see the following [GitLab issue](https://gitlab.com/gitlab-org/gitlab/-/issues/573776).

> [!NOTE]
>
> This integration is built on top of the [Claude Code CLI and Agent SDK](/docs/en/agent-sdk/overview), enabling programmatic use of Claude in your CI/CD jobs and custom automation workflows.

## Why use Claude Code with GitLab?

* **Instant MR creation**: Describe what you need, and Claude proposes a complete merge request (MR) with the changes and an explanation
* **Automated implementation**: Turn issues into working code with a single command or mention
* **Project-aware**: Claude follows your `CLAUDE.md` guidelines and existing code patterns
* **Simple setup**: Add one job to `.gitlab-ci.yml` and a masked CI/CD variable
* **Enterprise-ready**: Choose Claude API, Amazon Bedrock, or Google Cloud's Agent Platform to meet data residency and procurement needs
* **Secure by default**: Runs in your GitLab runners with your branch protection and approvals

## How it works

Claude Code uses GitLab CI/CD to run AI tasks in isolated jobs and commit results back via MRs:

1. **Event-driven orchestration**: GitLab listens for your chosen triggers (for example, a comment that mentions `@claude` in an issue, MR, or review thread). The job collects context from the thread and repository, builds prompts from that input, and runs Claude Code.

2. **Provider abstraction**: Use the provider that fits your environment:
   * Claude API (SaaS)
   * Amazon Bedrock (IAM-based access, cross-region options)
   * Google Cloud's Agent Platform (GCP-native, Workload Identity Federation)

With a cloud provider, pick regional endpoints to reduce latency and meet data-sovereignty requirements under your existing cloud agreements.
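
The provider choice comes down to a few environment variables, so the `claude` command itself can stay the same. This is a minimal sketch using the variables from this page's job examples; the hidden job names are hypothetical and the regions are example values.

```yaml theme={null}
# Hypothetical hidden jobs (a leading dot means GitLab never runs them directly).
# The Claude API needs no switch, only the ANTHROPIC_API_KEY CI/CD variable.

.provider-bedrock:
  variables:
    CLAUDE_CODE_USE_BEDROCK: "1"   # Send model requests to Amazon Bedrock
    AWS_REGION: "us-west-2"        # Example region

.provider-agent-platform:
  variables:
    CLAUDE_CODE_USE_VERTEX: "1"    # Send model requests to Google Cloud's Agent Platform
    CLOUD_ML_REGION: "us-east5"    # Example region
    ANTHROPIC_VERTEX_PROJECT_ID: "$GCP_PROJECT_ID"
```

A job can opt in with `extends: .provider-bedrock` or `extends: .provider-agent-platform`. These variables only select the provider and region; the job still has to obtain cloud credentials.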

## What can Claude do?

In a GitLab pipeline, Claude Code can:

* Create and update MRs from issue descriptions or comments
* Analyze performance regressions and propose optimizations
* Implement features directly in a branch, then open an MR
* Fix bugs and regressions identified by tests or comments
* Respond to follow-up comments to iterate on requested changes

## Setup

### Quick setup

The fastest way to get started is to add a minimal job to your `.gitlab-ci.yml` and set your API key as a masked variable.

1. **Add a masked CI/CD variable**
   * Go to **Settings** → **CI/CD** → **Variables**
   * Add `ANTHROPIC_API_KEY` (masked, protected as needed)

2. **Add a Claude job to `.gitlab-ci.yml`**

```yaml theme={null}
stages:
  - ai

claude:
  stage: ai
  image: node:24-alpine3.21
  # Adjust rules to fit how you want to trigger the job:
  # - manual runs
  # - merge request events
  # - web/API triggers when a comment contains '@claude'
  rules:
    - if: '$CI_PIPELINE_SOURCE == "web"'
    - if: '$CI_PIPELINE_SOURCE == "merge_request_event"'
  variables:
    GIT_STRATEGY: fetch
  before_script:
    - apk update
    - apk add --no-cache git curl bash
    - curl -fsSL https://claude.ai/install.sh | bash
    # The installer places claude in ~/.local/bin, which isn't on PATH in this image
    - export PATH="$HOME/.local/bin:$PATH"
  script:
    # Optional: start a GitLab MCP server if your setup provides one
    - /bin/gitlab-mcp-server || true
    # Use AI_FLOW_* variables when invoking via web/API triggers with context payloads
    - echo "$AI_FLOW_INPUT for $AI_FLOW_CONTEXT on $AI_FLOW_EVENT"
    - >
      claude
      -p "Task: ${AI_FLOW_INPUT:-'Review this MR and implement the requested changes'}"
      --permission-mode acceptEdits
      --allowedTools "Bash Read Edit Write mcp__gitlab"
      --debug
```

After you add the job and the `ANTHROPIC_API_KEY` variable, test the setup by running a pipeline manually from **CI/CD** → **Pipelines** or by triggering one from an MR. Claude proposes updates in a branch and opens an MR if needed.

> [!NOTE]
>
> To run on Amazon Bedrock or Google Cloud's Agent Platform instead of the Claude API, see the [Using with Amazon Bedrock and Google Cloud](#using-with-amazon-bedrock-and-google-cloud) section below for authentication and environment setup.

### Manual setup (recommended for production)

If you prefer a more controlled setup or need enterprise providers:

1. **Configure provider access**:
   * **Claude API**: Create and store `ANTHROPIC_API_KEY` as a masked CI/CD variable
   * **Amazon Bedrock**: Configure GitLab as an OIDC identity provider in AWS and create an IAM role for Amazon Bedrock
   * **Google Cloud's Agent Platform**: Configure Workload Identity Federation so Google Cloud trusts GitLab OIDC tokens

2. **Add project credentials for GitLab API operations**:
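   * Use `CI_JOB_TOKEN` by default. It can call only a limited set of GitLab API endpoints, so create a Project Access Token with `api` scope if the job needs more
   * If you use a Project Access Token, store it as a masked variable named `GITLAB_ACCESS_TOKEN`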

3. **Add the Claude job to `.gitlab-ci.yml`**: use the [Quick setup](#quick-setup) job for the Claude API, or a provider job from [Configuration examples](#configuration-examples)

4. **(Optional) Enable mention-driven triggers**:
   * Add a project webhook that sends "Comments (notes)" events to your event listener
   * When a comment contains `@claude`, have the listener call the pipeline trigger API with variables such as `AI_FLOW_INPUT` and `AI_FLOW_CONTEXT`
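
The Quick setup job's rules match only web and MR pipelines, so a pipeline started by the listener needs its own rule. This sketch assumes the listener authenticates with a pipeline trigger token (which sets `CI_PIPELINE_SOURCE` to `trigger`) and forwards the comment text unchanged in `AI_FLOW_INPUT`. The job name is hypothetical.

```yaml theme={null}
# Hypothetical job name; reuses the image, setup, and script of the Quick setup job
claude-mention:
  extends: claude
  rules:
    # Assumption: the listener passes the raw comment body as AI_FLOW_INPUT
    - if: '$CI_PIPELINE_SOURCE == "trigger" && $AI_FLOW_INPUT =~ /@claude/'
```

The listener would send a `POST` request to `/projects/:id/trigger/pipeline` with `token`, `ref`, and form fields such as `variables[AI_FLOW_INPUT]`. Confirm that your project settings allow pipeline variables. Because the comment becomes the prompt, the listener should also validate the webhook's secret token and check the commenter's permissions.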

## Example use cases

### Turn issues into MRs

In an issue comment:

```text wrap theme={null}
@claude implement this feature based on the issue description
```

Claude analyzes the issue and codebase, writes changes in a branch, and opens an MR for review.

### Get implementation help

In an MR discussion:

```text wrap theme={null}
@claude suggest a concrete approach to cache the results of this API call
```

Claude proposes changes, adds code with appropriate caching, and updates the MR.

### Fix bugs quickly

In an issue or MR comment:

```text wrap theme={null}
@claude fix the TypeError in the user dashboard component
```

Claude locates the bug, implements a fix, and updates the branch or opens a new MR.

## Using with Amazon Bedrock and Google Cloud

For enterprise environments, you can run Claude Code entirely on your cloud infrastructure with the same developer experience.

> [tab] Amazon Bedrock
>
> ### Prerequisites
>
> Before setting up Claude Code with Amazon Bedrock, you need:
>
> 1. An AWS account with Amazon Bedrock access to the desired Claude models
> 2. GitLab configured as an OIDC identity provider in AWS IAM
> 3. An IAM role with Amazon Bedrock permissions and a trust policy restricted to your GitLab project and refs
> 4. GitLab CI/CD variables for role assumption:
>    * `AWS_ROLE_TO_ASSUME` (role ARN)
>    * `AWS_REGION` (Amazon Bedrock region)
>
> ### Setup instructions
>
> Configure AWS to allow GitLab CI jobs to assume an IAM role via OIDC (no static keys).
>
> **Required setup:**
>
> 1. Enable Amazon Bedrock and request access to your target Claude models
> 2. Create an IAM OIDC provider for GitLab if not already present
> 3. Create an IAM role trusted by the GitLab OIDC provider, restricted to your project and protected refs
> 4. Attach least-privilege permissions for Amazon Bedrock invoke APIs
>
> Use the [Amazon Bedrock job example](#configuration-examples) to exchange the job's OIDC token for temporary AWS credentials at runtime.

> [tab] Google Cloud's Agent Platform
>
> ### Prerequisites
>
> Before setting up Claude Code with Google Cloud's Agent Platform, you need:
>
> 1. A Google Cloud project with:
>    * Google Cloud's Agent Platform API enabled
>    * Workload Identity Federation configured to trust GitLab OIDC
> 2. A dedicated service account with only the roles required for Google Cloud's Agent Platform
> 3. GitLab CI/CD variables:
>    * `GCP_WORKLOAD_IDENTITY_PROVIDER` (provider resource name without the `//iam.googleapis.com/` prefix, such as `projects/123456789/locations/global/workloadIdentityPools/my-pool/providers/my-provider`)
>    * `GCP_SERVICE_ACCOUNT` (service account email)
>    * `GCP_PROJECT_ID` (Google Cloud project ID)
>
> ### Setup instructions
>
> Configure Google Cloud to allow GitLab CI jobs to impersonate a service account via Workload Identity Federation.
>
> **Required setup:**
>
> 1. Enable the IAM Credentials API, the STS API, and Google Cloud's Agent Platform API
> 2. Create a Workload Identity Pool and provider for GitLab OIDC
> 3. Create a dedicated service account with the roles required for Google Cloud's Agent Platform
> 4. Grant the Workload Identity Federation (WIF) principal permission to impersonate the service account
>
> Use the [Agent Platform job example](#configuration-examples) to authenticate without storing keys.

## Configuration examples

Adapt these snippets to your pipeline by replacing the example `aud` values and regions with your own.

### Amazon Bedrock job example (OIDC)

**Prerequisites:**

* Amazon Bedrock enabled with access to your chosen Claude model(s)
* GitLab OIDC configured in AWS with a role that trusts your GitLab project and refs
* IAM role with Amazon Bedrock permissions (least privilege recommended)
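
One way to meet the OIDC and role prerequisites is an AWS CloudFormation template. This is a sketch, assuming your instance is `gitlab.example.com`, that URL is also the audience, and only the `main` branch of a hypothetical `my-group/my-project` project may assume the role. The permission list is a minimal starting point; check it against the models and inference profiles you use.

```yaml theme={null}
AWSTemplateFormatVersion: "2010-09-09"
Resources:
  GitLabOidcProvider:
    Type: AWS::IAM::OIDCProvider
    Properties:
      Url: https://gitlab.example.com      # Assumed GitLab instance URL
      ClientIdList:
        - https://gitlab.example.com       # Must match aud in the job's id_tokens block

  ClaudeBedrockRole:
    Type: AWS::IAM::Role
    Properties:
      AssumeRolePolicyDocument:
        Version: "2012-10-17"
        Statement:
          - Effect: Allow
            Principal:
              Federated: !Ref GitLabOidcProvider
            Action: sts:AssumeRoleWithWebIdentity
            Condition:
              StringEquals:
                "gitlab.example.com:aud": https://gitlab.example.com
                # Hypothetical project path; restricts access to one branch
                "gitlab.example.com:sub": "project_path:my-group/my-project:ref_type:branch:ref:main"
      Policies:
        - PolicyName: invoke-claude-models
          PolicyDocument:
            Version: "2012-10-17"
            Statement:
              # Assumed minimal permissions: invoke Anthropic models directly or via inference profiles
              - Effect: Allow
                Action:
                  - bedrock:InvokeModel
                  - bedrock:InvokeModelWithResponseStream
                Resource:
                  - arn:aws:bedrock:*::foundation-model/anthropic.*
                  - !Sub arn:aws:bedrock:*:${AWS::AccountId}:inference-profile/*

Outputs:
  RoleArn:
    Description: Value for the AWS_ROLE_TO_ASSUME CI/CD variable
    Value: !GetAtt ClaudeBedrockRole.Arn
```

The `sub` condition matters most. Without it, any project on the same GitLab instance could request a token with this audience and assume the role.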

**Required CI/CD variables:**

* `AWS_ROLE_TO_ASSUME`: ARN of the IAM role for Amazon Bedrock access
* `AWS_REGION`: Amazon Bedrock region (for example, `us-west-2`)

GitLab mints the job's OIDC token from the `id_tokens:` block and exposes it as `GITLAB_OIDC_TOKEN`. Set `aud` to the audience value you configured on the IAM OIDC identity provider in AWS, for example your GitLab instance URL.

```yaml theme={null}
stages:
  - ai

claude-bedrock:
  stage: ai
  image: node:24-alpine3.21
  rules:
    - if: '$CI_PIPELINE_SOURCE == "web"'
  id_tokens:
    GITLAB_OIDC_TOKEN:
      aud: https://gitlab.example.com
  before_script:
    - apk add --no-cache bash curl jq git aws-cli
    - curl -fsSL https://claude.ai/install.sh | bash
    # The installer places claude in ~/.local/bin, which isn't on PATH in this image
    - export PATH="$HOME/.local/bin:$PATH"
    # Exchange the job's OIDC token for AWS credentials
    - export AWS_WEB_IDENTITY_TOKEN_FILE="/tmp/oidc_token"
    - printf "%s" "$GITLAB_OIDC_TOKEN" > "$AWS_WEB_IDENTITY_TOKEN_FILE"
    - >
      aws sts assume-role-with-web-identity
      --role-arn "$AWS_ROLE_TO_ASSUME"
      --role-session-name "gitlab-claude-$(date +%s)"
      --web-identity-token "file://$AWS_WEB_IDENTITY_TOKEN_FILE"
      --duration-seconds 3600 > /tmp/aws_creds.json
    - export AWS_ACCESS_KEY_ID="$(jq -r .Credentials.AccessKeyId /tmp/aws_creds.json)"
    - export AWS_SECRET_ACCESS_KEY="$(jq -r .Credentials.SecretAccessKey /tmp/aws_creds.json)"
    - export AWS_SESSION_TOKEN="$(jq -r .Credentials.SessionToken /tmp/aws_creds.json)"
  script:
    - /bin/gitlab-mcp-server || true
    - >
      claude
      -p "Task: ${AI_FLOW_INPUT:-'Implement the requested changes and open an MR'}"
      --permission-mode acceptEdits
      --allowedTools "Bash Read Edit Write mcp__gitlab"
      --debug
  variables:
    # Fallback only: a project-level AWS_REGION CI/CD variable takes precedence
    AWS_REGION: "us-west-2"
    CLAUDE_CODE_USE_BEDROCK: "1"
```

> [!NOTE]
>
> Model IDs for Amazon Bedrock include region-specific prefixes (for example, `us.anthropic.claude-sonnet-4-6`). Pass the desired model via your job configuration or prompt if your workflow supports it.
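
As a minimal sketch, you can pin the model through `ANTHROPIC_MODEL` without touching the script. The job name is hypothetical, and the example assumes your account has access to this model ID from `AWS_REGION`.

```yaml theme={null}
# Hypothetical job name; extends merges this variable with those of claude-bedrock
claude-bedrock-pinned:
  extends: claude-bedrock
  variables:
    # Assumption: this model is available to your account in a US region
    ANTHROPIC_MODEL: "us.anthropic.claude-sonnet-4-6"
```

Both jobs share the same rules, so either run only one of them or set the variable directly on `claude-bedrock`.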

### Agent Platform job example (Workload Identity Federation)

**Prerequisites:**

* Google Cloud's Agent Platform API enabled in your GCP project
* Workload Identity Federation configured to trust GitLab OIDC
* A service account with permissions for Google Cloud's Agent Platform

**Required CI/CD variables:**

* `GCP_WORKLOAD_IDENTITY_PROVIDER`: provider resource name without the `//iam.googleapis.com/` prefix, such as `projects/123456789/locations/global/workloadIdentityPools/my-pool/providers/my-provider`
* `GCP_SERVICE_ACCOUNT`: service account email
* `GCP_PROJECT_ID`: Google Cloud project ID
* `CLOUD_ML_REGION`: Google Cloud's Agent Platform region (for example, `us-east5`)

GitLab mints the job's OIDC token from the `id_tokens:` block and exposes it as `GITLAB_OIDC_TOKEN`. Set `aud` to the audience value you configured on the Workload Identity Pool provider, for example your GitLab instance URL. The job writes the token to a file, and the credential configuration's `credential_source` entry tells Google's auth libraries to read it from there. Setting `GOOGLE_APPLICATION_CREDENTIALS` to the credential configuration file makes it available to Claude Code through [Application Default Credentials](/docs/en/google-vertex-ai#3-configure-gcp-credentials).

```yaml theme={null}
stages:
  - ai

claude-vertex:
  stage: ai
  image: gcr.io/google.com/cloudsdktool/google-cloud-cli:slim
  rules:
    - if: '$CI_PIPELINE_SOURCE == "web"'
  id_tokens:
    GITLAB_OIDC_TOKEN:
      aud: https://gitlab.example.com
  before_script:
    - apt-get update && apt-get install -y git && apt-get clean
    - curl -fsSL https://claude.ai/install.sh | bash
    # The installer places claude in ~/.local/bin, which isn't on PATH in this image
    - export PATH="$HOME/.local/bin:$PATH"
    # Write the job's OIDC token where credential_source expects it
    - printf "%s" "$GITLAB_OIDC_TOKEN" > /tmp/oidc_token
    # Write the WIF credential configuration to a file (no downloaded keys)
    - |
      cat > /tmp/cred.json <<EOF
      {
        "type": "external_account",
        "audience": "//iam.googleapis.com/${GCP_WORKLOAD_IDENTITY_PROVIDER}",
        "subject_token_type": "urn:ietf:params:oauth:token-type:jwt",
        "token_url": "https://sts.googleapis.com/v1/token",
        "credential_source": {
          "file": "/tmp/oidc_token"
        },
        "service_account_impersonation_url": "https://iamcredentials.googleapis.com/v1/projects/-/serviceAccounts/${GCP_SERVICE_ACCOUNT}:generateAccessToken"
      }
      EOF
    # Expose the credentials to Claude Code via Application Default Credentials
    - export GOOGLE_APPLICATION_CREDENTIALS=/tmp/cred.json
    # Authenticate the gcloud CLI with the same credential configuration
    - gcloud auth login --cred-file=/tmp/cred.json
    - gcloud config set project "$GCP_PROJECT_ID"
  script:
    - /bin/gitlab-mcp-server || true
    - >
      CLOUD_ML_REGION="${CLOUD_ML_REGION:-us-east5}"
      claude
      -p "Task: ${AI_FLOW_INPUT:-'Review and update code as requested'}"
      --permission-mode acceptEdits
      --allowedTools "Bash Read Edit Write mcp__gitlab"
      --debug
  variables:
    # Fallback only: a project-level CLOUD_ML_REGION CI/CD variable takes precedence
    CLOUD_ML_REGION: "us-east5"
    CLAUDE_CODE_USE_VERTEX: "1"
    ANTHROPIC_VERTEX_PROJECT_ID: "$GCP_PROJECT_ID"
```

> [!NOTE]
>
> With Workload Identity Federation, you do not need to store service account keys. Use repository-specific trust conditions and least-privilege service accounts.
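
A repository-specific trust condition lives on the Workload Identity Pool provider. This sketch writes it as a `gcloud` flags file, reusing the example `my-pool` name and audience from this page. The file name and the `my-group/my-project` path are hypothetical, and it assumes the pool already exists.

```yaml theme={null}
# gitlab-provider.yaml (hypothetical file name)
--location: global
--workload-identity-pool: my-pool
--issuer-uri: https://gitlab.example.com   # Assumed GitLab instance URL
--allowed-audiences:
  - https://gitlab.example.com             # Must match aud in the job's id_tokens block
# Map GitLab ID token claims to Google Cloud attributes
--attribute-mapping:
  google.subject: assertion.sub
  attribute.project_path: assertion.project_path
# Accept tokens only from one (hypothetical) project and only for protected refs
--attribute-condition: "assertion.project_path == 'my-group/my-project' && assertion.ref_protected == 'true'"
```

An administrator could apply it once with `gcloud iam workload-identity-pools providers create-oidc my-provider --flags-file=gitlab-provider.yaml`. The provider then rejects tokens from other projects before any service account impersonation takes place.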

## Best practices

### CLAUDE.md configuration

Create a `CLAUDE.md` file at the repository root to define coding standards, review criteria, and project-specific rules. Claude reads this file during runs and follows your conventions when proposing changes.

### Security considerations

**Never commit API keys or cloud credentials to your repository**. Always use GitLab CI/CD variables:

* Add `ANTHROPIC_API_KEY` as a masked variable (and protect it if needed)
* Use provider-specific OIDC where possible (no long-lived keys)
* Limit job permissions and network egress
* Review Claude's MRs as you would any other contributor's
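
Limiting job permissions can happen at two layers: when the job runs and which tools Claude may use. This is a minimal sketch of a read-only review job that builds on the Quick setup `claude` job; the job name and prompt are hypothetical.

```yaml theme={null}
# Hypothetical read-only variant of the Quick setup job
claude-review-readonly:
  extends: claude
  rules:
    # Run only for manual pipelines on protected refs, where protected variables are available
    - if: '$CI_PIPELINE_SOURCE == "web" && $CI_COMMIT_REF_PROTECTED == "true"'
  script:
    # Allow file reads and deny shell access and file changes
    - >
      claude
      -p "Review the code on this branch for bugs and report your findings"
      --allowedTools "Read"
      --disallowedTools "Bash Edit Write"
```

The findings appear in the job log. Network egress is not controlled here; restrict it at the runner or firewall level.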

### Optimizing performance

* Keep `CLAUDE.md` focused and concise
* Write clear issue and MR descriptions to reduce iterations
* Cache npm and package installs in runners where possible
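
GitLab caches only paths inside the project directory, so npm's cache has to be moved there first. This sketch assumes a Node.js project with a `package-lock.json` at the repository root and builds on the Quick setup `claude` job; the job name is hypothetical.

```yaml theme={null}
# Hypothetical job name; assumes package-lock.json exists at the repository root
claude-cached:
  extends: claude
  variables:
    # Move npm's cache inside the project directory so GitLab can store it
    npm_config_cache: "$CI_PROJECT_DIR/.npm"
  cache:
    key:
      files:
        - package-lock.json   # The cache key changes when the lockfile changes
    paths:
      - .npm/
  before_script:
    # Keep the original setup steps, then install dependencies from the cache when possible
    - !reference [claude, before_script]
    - npm ci --prefer-offline
```

Add `.npm/` to `.gitignore` so the cache does not end up in Claude's commits.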

### CI costs

When using Claude Code with GitLab CI/CD, be aware of associated costs:

* **GitLab Runner time**:
  * Claude runs on your GitLab runners and consumes compute minutes
  * See your GitLab plan's runner billing for details

* **API costs**:
  * Each Claude interaction consumes tokens based on prompt and response size
  * Token usage varies by task complexity and codebase size
  * See [Anthropic pricing](https://platform.claude.com/docs/en/about-claude/pricing) for details

* **Cost optimization tips**:
  * Use specific `@claude` commands to reduce unnecessary turns
  * Set appropriate `--max-turns` and job `timeout` values
  * Limit concurrency to control parallel runs
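
The turn, time, and concurrency limits can be combined in one job. This is a minimal sketch built on the Quick setup `claude` job; the job name, resource group name, and limit values are assumptions to tune for your tasks.

```yaml theme={null}
# Hypothetical job name and example limits
claude-bounded:
  extends: claude
  timeout: 30m             # GitLab stops the job after 30 minutes
  resource_group: claude   # Jobs in this group run one at a time across pipelines
  script:
    # --max-turns caps how many turns Claude takes in a single run
    - >
      claude
      -p "Task: ${AI_FLOW_INPUT:-Review this MR and implement the requested changes}"
      --max-turns 10
      --permission-mode acceptEdits
      --allowedTools "Bash Read Edit Write mcp__gitlab"
```

`--max-turns` mainly limits API usage, while `timeout` and `resource_group` limit runner time and parallel runs.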

## Troubleshooting

### Claude not responding to @claude commands

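* Verify that your pipeline is triggered (manually, by an MR event, or by a webhook listener for note events) and that the job's `rules` match that trigger
* Ensure `ANTHROPIC_API_KEY` or your cloud provider variables are available to the job; protected variables are exposed only to pipelines on protected branches and tags
* Check that the comment contains `@claude` (not `/claude`) and that your mention trigger is configured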
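
A temporary diagnostic job can cover these checks without printing secrets. This sketch assumes the Claude API and an existing `ai` stage; the job name and image are assumptions.

```yaml theme={null}
# Hypothetical temporary job; remove it after debugging
claude-debug-trigger:
  stage: ai
  image: alpine:3.21
  rules:
    - when: always   # Run in every pipeline, whatever triggered it
  script:
    - |
      echo "Pipeline source: $CI_PIPELINE_SOURCE"
      # Report whether the key is set without revealing its value
      if [ -n "${ANTHROPIC_API_KEY:-}" ]; then
        echo "ANTHROPIC_API_KEY is set"
      else
        echo "ANTHROPIC_API_KEY is missing"
      fi
      # Check whether the forwarded comment contains the mention
      case "${AI_FLOW_INPUT:-}" in
        *@claude*) echo "Mention found in AI_FLOW_INPUT" ;;
        *) echo "No @claude mention in AI_FLOW_INPUT" ;;
      esac
```

Compare the printed pipeline source with your Claude job's `rules`. If no pipeline appears at all, the problem is likely in the webhook or listener.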

### Job can't write comments or open MRs

* Ensure `CI_JOB_TOKEN` has sufficient permissions for the project, or use a Project Access Token with `api` scope
* Check that `mcp__gitlab` is included in `--allowedTools`
* Confirm that the job runs in an MR pipeline or receives enough context through `AI_FLOW_*` variables
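
To rule out a token problem, you can ask GitLab which scopes the token has. This sketch assumes you stored a Project Access Token as `GITLAB_ACCESS_TOKEN` and that your GitLab version accepts it on the `personal_access_tokens/self` endpoint; the job name and image are assumptions.

```yaml theme={null}
# Hypothetical job that fails if the token is invalid or lacks the api scope
check-gitlab-token:
  stage: ai
  image: alpine:3.21
  rules:
    - if: '$CI_PIPELINE_SOURCE == "web"'
  before_script:
    - apk add --no-cache curl jq
  script:
    - |
      # Assumption: this endpoint describes the token used for the request
      curl --silent --show-error --fail \
        --header "PRIVATE-TOKEN: $GITLAB_ACCESS_TOKEN" \
        --output /tmp/token.json \
        "$CI_API_V4_URL/personal_access_tokens/self"
      # jq -e exits non-zero when "api" is not in the scopes array
      jq -e '.scopes | index("api")' /tmp/token.json
```

The scope alone is not enough; the token's role in the project must also allow commenting, pushing branches, and opening MRs.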

### Authentication errors

* **For Claude API**: Confirm `ANTHROPIC_API_KEY` is valid and unexpired
* **For Amazon Bedrock or Google Cloud's Agent Platform**: Verify the OIDC or Workload Identity Federation configuration, role assumption or service account impersonation, and CI/CD variable names; confirm that the model is available in your region
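
To separate credential problems from model problems, you can run each provider job's authentication steps without calling Claude. This sketch assumes the `claude-bedrock` and `claude-vertex` jobs from [Configuration examples](#configuration-examples) are in your pipeline; the new job names are hypothetical.

```yaml theme={null}
# Hypothetical jobs that inherit before_script (authentication) and replace script
check-bedrock-auth:
  extends: claude-bedrock
  script:
    # Prints the assumed role if the OIDC exchange succeeded
    - aws sts get-caller-identity

check-vertex-auth:
  extends: claude-vertex
  script:
    # Fails if the token exchange or impersonation is rejected; the token itself is discarded
    - gcloud auth print-access-token > /dev/null
```

If these jobs pass but Claude still fails, check model access, IAM permissions, and the region next.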

## Advanced configuration

### Common parameters and variables

Control Claude Code runs in your jobs with these CLI flags, GitLab keywords, and variables:

* `-p`: provide instructions inline, for example `claude -p "Review this MR"`
* `--max-turns`: limit the number of turns Claude takes in a single run
* `timeout`: limit total job execution time with GitLab's job-level `timeout` keyword, for example `timeout: 30m`
* `ANTHROPIC_API_KEY`: required for the Claude API (not used for Amazon Bedrock or Google Cloud's Agent Platform)
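* Provider-specific variables: `CLAUDE_CODE_USE_BEDROCK` and `AWS_REGION` for Amazon Bedrock; `CLAUDE_CODE_USE_VERTEX`, `ANTHROPIC_VERTEX_PROJECT_ID`, and `CLOUD_ML_REGION` for Google Cloud's Agent Platform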

> [!NOTE]
>
> Exact flags and parameters may vary by version of `@anthropic-ai/claude-code`. Run `claude --help` in your job to see supported options.
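
The install script runs in every job, so the installed version can change between pipelines. A small manual job, sketched here with a hypothetical name on top of the Quick setup `claude` job, shows what your runners currently install.

```yaml theme={null}
# Hypothetical job name; installs Claude Code the same way as the Quick setup job
claude-cli-info:
  extends: claude
  rules:
    - if: '$CI_PIPELINE_SOURCE == "web"'
      when: manual
      allow_failure: true   # Do not block the pipeline while the job waits to be started
  script:
    - claude --version   # Installed version
    - claude --help      # Flags supported by that version
```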

### Customizing Claude's behavior

You can guide Claude in two primary ways:

1. **CLAUDE.md**: Define coding standards, security requirements, and project conventions. Claude reads this during runs and follows your rules.
2. **Custom prompts**: Pass task-specific instructions via `-p` in the job. Use different prompts for different jobs (for example, review, implement, refactor).
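
One way to keep per-job prompts maintainable is a shared script that reads the prompt from a variable. This is a minimal sketch built on the Quick setup `claude` job; the job names, the prompts, and the `CLAUDE_PROMPT` variable are hypothetical.

```yaml theme={null}
# Hidden template: CLAUDE_PROMPT is a hypothetical variable, not one Claude Code reads itself
.claude-task:
  extends: claude
  script:
    - >
      claude
      -p "$CLAUDE_PROMPT"
      --permission-mode acceptEdits
      --allowedTools "Bash Read Edit Write mcp__gitlab"

claude-review:
  extends: .claude-task
  rules:
    - if: '$CI_PIPELINE_SOURCE == "merge_request_event"'   # Runs on each MR pipeline
  variables:
    CLAUDE_PROMPT: "Review this MR against the rules in CLAUDE.md"

claude-refactor:
  extends: .claude-task
  rules:
    - if: '$CI_PIPELINE_SOURCE == "web"'
      when: manual   # Starts only when someone runs it
  variables:
    CLAUDE_PROMPT: "Refactor duplicated code without changing behavior"
```

Conventions that apply to every run belong in `CLAUDE.md`, which keeps each job's prompt short and specific to its task.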