# Keep Claude working toward a goal
Source: https://code.claude.com/docs/en/goal

Set a completion condition with /goal and Claude keeps working until it's met, a model judges it impossible, or an error you have to fix clears the goal.

The `/goal` command sets a completion condition, and Claude keeps working toward it without you prompting each step. After each turn, a model checks whether the condition holds. If the model judges it not yet met, Claude starts another turn instead of returning control to you. The goal clears automatically when the condition is met, when the model judges the condition impossible to satisfy, or when a turn fails on [an error you have to fix](#errors-you-have-to-fix-clear-the-goal).

Use a goal for substantial work with a verifiable end state:

* Migrating a module to a new API until every call site compiles and tests pass
* Implementing a design doc until all acceptance criteria hold
* Splitting a large file into focused modules until each is under a size budget
* Working through a labeled issue backlog until the queue is empty

## Compare ways to keep a session running

Three approaches keep the current session running between prompts. Pick based on what should start the next turn:

| Approach | Next turn starts when | Stops when |
| :- | :- | :- |
| `/goal` | The previous turn finishes, or, in an interactive session, an [idle check-in](#background-work-defers-evaluation) or an [automatic retry](#other-errors-retry-or-pause-the-goal) comes due | A model confirms the condition is met or judges it impossible, or a turn fails on [an error you have to fix](#errors-you-have-to-fix-clear-the-goal), or you run [`/goal clear`](#clear-a-goal) |
| [`/loop`](/docs/en/scheduled-tasks#run-a-prompt-repeatedly-with-%2Floop) | A time interval elapses | You stop it, or [the loop ends on its own](/docs/en/scheduled-tasks#stop-a-loop) |
| [Stop hook](/docs/en/hooks-guide#prompt-based-hooks) | The previous turn finishes | Your own script or prompt decides |

`/goal` and a Stop hook both fire after every turn. `/goal` is a session-scoped shortcut: you type a condition and it's active for the current session only. A Stop hook lives in your settings file, applies to every session in its scope, and can run a script for deterministic checks or a prompt for model-evaluated ones.
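
For comparison, a deterministic Stop hook check might look like the minimal sketch below. The script name and the `check_or_block` helper are hypothetical. It assumes the hook convention that exit code 2 blocks the stop and passes stderr back to Claude, so confirm that against the hooks reference before relying on it.

```bash
#!/usr/bin/env bash
# Hypothetical Stop hook script: check-or-block.sh <command> [args...]
# Assumption: exit 0 lets Claude stop; exit 2 blocks the stop and
# hands the stderr message back to Claude.

check_or_block() {
  # Run the check silently; only its exit status matters.
  if "$@" </dev/null >/dev/null 2>&1; then
    return 0
  fi
  echo "Not done yet: '$*' still fails. Fix it and run it again." >&2
  return 2
}

# Run the check only when a command was passed on the command line.
if [ "$#" -gt 0 ]; then
  check_or_block "$@"
  exit $?
fi
```

Registered as `check-or-block.sh npm test`, the script decides from an exit code alone, whereas `/goal` asks a model to judge what appears in the transcript.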

[Auto mode](/docs/en/auto-mode-config) on its own approves tool calls within a single turn but doesn't start a new one. Claude stops when it judges the work done. `/goal` adds a separate evaluator that checks your condition after every turn, so completion is decided by a fresh model rather than the one doing the work. The two are complementary: auto mode removes per-tool prompts, and `/goal` removes per-turn prompts.

> [!TIP]
>
> The approaches above keep the current session running. You can also schedule work that runs independently of any open session, such as nightly tests or morning triage. See [scheduling options](/docs/en/scheduled-tasks#compare-scheduling-options) for cloud and Desktop scheduled tasks.

## Use `/goal`

One goal can be active per session. The same command sets, checks, and clears it depending on the argument.

### Set a goal

Run `/goal` followed by the condition you want satisfied. If a goal is already active, the new one replaces it.

```text
/goal all tests in test/auth pass and the lint step is clean
```

Setting a goal starts a turn immediately, with the condition itself as the directive. You don't need to send a separate prompt. While the goal is active, a `◎ /goal active` indicator shows how long the goal has been running.

A goal doesn't change your permission mode. To let goal turns run unattended, run `/goal` in [auto mode](/docs/en/auto-mode-config). In [Manual mode](/docs/en/permission-modes), Claude still asks before tool calls that your settings don't already allow, such as the test command above.

While the goal is active, the transcript shows each verdict the evaluator returns. Press Ctrl+O to see the reason behind a verdict. The status view also shows the most recent reason, which tells you what Claude is working toward next.

### Write an effective condition

The [evaluator](#how-evaluation-works) judges your condition against what Claude has surfaced in the conversation. It doesn't run commands or read files independently, so write the condition as something Claude's own output can demonstrate. "All tests in `test/auth` pass" works because Claude runs the tests and the result appears in the transcript for the evaluator to read.

A condition that holds up across many turns usually has:

* **One measurable end state**: a test result, a build exit code, a file count, an empty queue
* **A stated check**: how Claude should prove it, such as "`npm test` exits 0" or "`git status` is clean"
* **Constraints that matter**: anything that must not change on the way there, such as "no other test file is modified"

The condition can be up to 4,000 characters.

To bound how long a goal runs, include a turn or time clause in the condition, such as `or stop after 20 turns`.
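
One way to put these parts together is a small helper that joins an end state, a check, a constraint, and a turn limit, then enforces the 4,000-character limit. This is a sketch: the `build_condition` helper and its sentence template are hypothetical.

```bash
# Hypothetical helper: assemble a /goal condition from its four parts.
build_condition() {
  local end_state="$1" check="$2" constraint="$3" max_turns="$4"
  local condition="$end_state, shown by $check, and $constraint, or stop after $max_turns turns"

  # Reject anything over the 4,000-character limit.
  if [ "${#condition}" -gt 4000 ]; then
    echo "condition is ${#condition} characters; the limit is 4000" >&2
    return 1
  fi
  printf '%s\n' "$condition"
}

build_condition "all tests in test/auth pass" "npm test exiting 0" \
  "no other test file is modified" 20
# all tests in test/auth pass, shown by npm test exiting 0, and no other test file is modified, or stop after 20 turns
```

Paste the printed line after `/goal`. The condition is free text, so the template is only a reminder to include each part.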

### Check status

Run `/goal` with no arguments to see the current state.

```text
/goal
```

If a goal is active, the status shows:

* The condition
* How long it has been running
* How many turns have been evaluated
* The current token spend
* The evaluator's most recent reason

The turn count and the most recent reason appear after the first evaluation has run.

If no goal is active but one was achieved or [ended by its own stop rule](#when-a-goal-ends-at-a-limit-in-its-condition) earlier in the session, the status in your terminal shows that goal's condition, how it ended, and its duration, turn count, and output tokens.

### Clear a goal

Run `/goal clear` to remove an active goal before it resolves.

```text
/goal clear
```

Claude prints `Goal cleared:` followed by the condition to confirm, or `No goal set` if nothing was active.

`stop`, `off`, `reset`, `none`, and `cancel` are accepted as aliases for `clear`. Running `/clear` to start a new conversation also removes any active goal.
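
The way the argument selects an action can be sketched as a small dispatcher. The `goal_action` helper is hypothetical.

```bash
# Hypothetical model of how the /goal argument picks an action.
goal_action() {
  case "${1-}" in
    "") echo "status" ;;                               # no argument
    clear|stop|off|reset|none|cancel) echo "clear" ;;  # clear and its aliases
    *) echo "set" ;;                                   # anything else is a condition
  esac
}

goal_action ""                  # status
goal_action "cancel"            # clear
goal_action "npm test exits 0"  # set
```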

### Resume with an active goal

A goal that was still active when the session ended comes back when you [resume the session](/docs/en/sessions#resume-a-session) with `--continue`, `--resume`, or the [session picker](/docs/en/sessions#use-the-session-picker). Restoring from the `claude --resume` picker requires Claude Code v2.1.239 or later.

When the goal is restored, its turn count and timer reset.
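
If you move between machines with different versions installed, a wrapper can open the picker only where it restores goals. This is a minimal sketch: both helpers are hypothetical, and it assumes `claude --version` prints a three-part version number as its first word.

```bash
# Hypothetical helper: succeed when version $1 is at least version $2.
version_at_least() {
  local lowest
  # Sort both versions numerically by field and keep the smaller one.
  lowest=$(printf '%s\n%s\n' "$1" "$2" | sort -t. -k1,1n -k2,2n -k3,3n | head -n 1)
  [ "$lowest" = "$2" ]
}

# Hypothetical wrapper: use the picker on v2.1.239 or later, else --continue.
resume_goal_session() {
  local installed
  # Assumption: the version number is the first word of the output.
  installed=$(claude --version | cut -d' ' -f1)
  if version_at_least "$installed" 2.1.239; then
    claude --resume
  else
    claude --continue
  fi
}
```

Run `resume_goal_session` from the project directory. The fallback skips the picker and reopens the most recent conversation.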

### Run non-interactively

`/goal` works in [non-interactive mode](/docs/en/headless), in the [desktop app](/docs/en/desktop), and through [Remote Control](/docs/en/remote-control).

To run a goal's whole loop in one invocation, use the `-p` flag. This command also turns on [auto mode](/docs/en/permission-modes#eliminate-prompts-with-auto-mode) so Claude can edit files:

```bash
claude -p "/goal CHANGELOG.md has an entry for every PR merged this week" --permission-mode auto
```

With the default text output, Claude's final response prints when the loop ends, so a goal that runs many turns can look stuck. Add `--output-format stream-json --verbose` to emit each message as the loop runs.
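
A minimal sketch that combines these flags, wrapped in a hypothetical `run_goal` function so the condition is the only thing you change between runs:

```bash
# Hypothetical wrapper: run one goal non-interactively and stream its messages.
run_goal() {
  claude -p "/goal $1" \
    --permission-mode auto \
    --output-format stream-json --verbose
}
```

For example, `run_goal "npm test exits 0, or stop after 20 turns" | tee goal-run.jsonl` shows progress as it happens and keeps a copy in a log file whose name is up to you.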

Interrupt the process with Ctrl+C to stop a non-interactive goal before it resolves.

## How evaluation works

`/goal` is a wrapper around a session-scoped [prompt-based Stop hook](/docs/en/hooks#prompt-based-hooks). Each time Claude finishes a turn, Claude Code sends the condition and the conversation so far to your configured [small fast model](/docs/en/model-config). The model returns one of three verdicts, each with a short reason:

* **Not yet met**: Claude keeps working and takes the reason as guidance for the next turn.
* **Met**: Claude Code clears the goal and records in the transcript that the goal was achieved or that it [ended at a limit in its condition](#when-a-goal-ends-at-a-limit-in-its-condition).
* **Impossible**: the evaluator judged that the condition can never be satisfied. Claude Code clears the goal and records a failed entry in the transcript along with the reason. You don't need to clear it yourself.

If Claude answers the evaluator several turns in a row without using a tool, Claude Code stops the loop and returns control to you with the goal still set. Evaluation resumes after your next prompt. The [hooks guide](/docs/en/hooks-guide#stop-hook-hits-the-block-cap) explains the underlying mechanism.
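
The loop can be sketched as a simulation over scripted turns, which shows how the three verdicts and the no-tool check interact. The `simulate_goal` helper and the `tools:verdict` input format are hypothetical, and the cap of 8 is the Stop hook block cap from the hooks guide: eight blocks in a row with no tool call from Claude in between.

```bash
# Hypothetical simulation. Each argument is "<tool|none>:<not_yet|met|impossible>".
simulate_goal() {
  local cap=8  # Stop hook block cap
  local streak=0 turn=0 step tools verdict

  for step in "$@"; do
    turn=$((turn + 1))
    tools=${step%%:*}
    verdict=${step#*:}

    # Met and impossible both clear the goal.
    case "$verdict" in
      met) echo "cleared: met (turn $turn)"; return 0 ;;
      impossible) echo "cleared: impossible (turn $turn)"; return 0 ;;
    esac

    # Not yet met: count blocks in a row with no tool call in between.
    if [ "$tools" = "none" ]; then
      streak=$((streak + 1))
    else
      streak=1
    fi

    if [ "$streak" -ge "$cap" ]; then
      echo "stopped: goal still set (turn $turn)"
      return 0
    fi
  done
  echo "active (turn $turn)"
}

simulate_goal tool:not_yet tool:not_yet tool:met      # cleared: met (turn 3)
simulate_goal none:not_yet none:not_yet none:not_yet none:not_yet \
  none:not_yet none:not_yet none:not_yet none:not_yet  # stopped: goal still set (turn 8)
```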

### When a goal ends at a limit in its condition

If you see `Goal ended by its own stop rule` in your terminal, the goal reached a limit or exit in its [condition](#write-an-effective-condition), such as `or stop after 20 turns`. The work may be unfinished, so read the reason under the message to see what's left. To have Claude continue, [set the goal again](#set-a-goal) with a new limit.

### When a turn fails

When a turn fails, Claude Code clears the goal if the error is one you have to fix. After any other error, the goal stays set.

#### Errors you have to fix clear the goal

If a turn fails on an error that won't clear until you fix it, Claude Code clears the goal and prints a warning naming the cause. The warning starts with `Goal cleared after an unrecoverable error` and ends with `Run /goal again to continue`. Fix the cause, then [set the goal again](#set-a-goal) with `/goal <condition>`. Failures that clear the goal include:

* An authentication failure, when Claude Code manages its own credentials. When a host manages them for you, such as the desktop app or a [cloud session](/docs/en/claude-code-on-the-web), Claude Code leaves the goal active because the host restores access on its own.
* A disk too full for Claude Code to renew your claude.ai login, when Claude Code manages its own credentials. The warning shows `(disk full)`. [Free space on the disk holding the Claude Code config directory](/docs/en/errors#could-not-refresh-your-login-disk-full).
* An exhausted credit balance
* A context overflow that [auto-compaction](/docs/en/model-config#set-the-auto-compact-window) couldn't clear
* A model that isn't available
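
Two of these failures depend on who manages the credentials, which a short lookup makes easier to see. This is a sketch: the `goal_after_failure` helper and its labels are hypothetical, and it covers only the failures listed above, so other errors may also clear the goal.

```bash
# Hypothetical lookup: $1 is an error label, $2 is who manages credentials
# ("self" for Claude Code, "host" for the desktop app or a cloud session).
goal_after_failure() {
  case "$1:$2" in
    # These clear the goal only when Claude Code manages its own credentials.
    auth:self|disk_full:self) echo "cleared" ;;
    # Assumption: these clear the goal whoever manages credentials.
    credits:*|context_overflow:*|model_unavailable:*) echo "cleared" ;;
    *) echo "kept" ;;
  esac
}

goal_after_failure auth self  # cleared
goal_after_failure auth host  # kept
```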

#### Other errors retry or pause the goal

After any other failure, the goal stays set. In an interactive session on Claude Code v2.1.269 or later, Claude Code also prints a line naming the cause and either retries on its own or waits for you:

* **Retry**: after a failure that tends to clear on its own, such as an overloaded server or a dropped connection, a notice starting with `Goal still active` shows the wait before the next attempt. After three automatic retries, the goal pauses instead.
* **Pause**: after a failure that a retry would only repeat, such as an API rate limit, a claude.ai [usage limit](/docs/en/errors#youve-hit-your-session-limit), or a hook that ended the turn, a notice starting with `Goal paused` names the cause. If the session is [waiting to continue automatically when a usage limit resets](/docs/en/interactive-mode#wait-for-a-usage-limit-to-reset), Claude resumes work toward the goal then.

Send a message at any time to start the next turn immediately. To turn automatic retries off, set [`CLAUDE_CODE_GOAL_CHECKIN_MINUTES`](/docs/en/env-vars) to `0`, which also turns [check-ins](#background-work-defers-evaluation) off.
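
The retry-or-pause choice can be sketched as follows. The `next_step` helper and its error labels are hypothetical.

```bash
# Hypothetical model: $1 is an error label, $2 is retries already made.
next_step() {
  local error="$1" retries="$2"

  case "$error" in
    overloaded|connection_dropped)
      # Transient failures retry up to three times.
      if [ "$retries" -lt 3 ]; then
        echo "retry"
      else
        echo "pause"
      fi
      ;;
    *)
      # Rate limits, usage limits, and hook-ended turns would only repeat.
      echo "pause"
      ;;
  esac
}

next_step overloaded 0  # retry
next_step overloaded 3  # pause
next_step rate_limit 0  # pause
```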

### Background work defers evaluation

If a subagent or a background shell command is still running when a turn ends, Claude Code skips the evaluation for that turn. It evaluates at the end of the next turn that finishes with no background work running. When the background work finishes, Claude Code delivers the result to Claude as a new turn, so you don't have to prompt.

Once background work has kept the goal waiting for 30 minutes, a check-in is due. In the check-in, Claude Code lists the running tasks and asks Claude to read their output, keep waiting if they're progressing, and fix or stop any that are stuck. After the first check-in, the wait doubles before each later check-in, up to four times the first interval. With the default, the second check-in comes 1 hour after the first, and later ones come every 2 hours. Claude Code delivers each due check-in, including the first, in one of two ways:

* **When a turn ends**: Claude Code delivers the check-in at the end of the next turn that finishes with the work still running. In a non-interactive session, such as one started with `-p`, this is the only way Claude Code delivers check-ins.
* **While the session is idle**: in an interactive session, Claude Code also starts a turn on its own to deliver the check-in instead of waiting for your next prompt. If the background work has stopped without reporting a result, Claude Code asks Claude to continue toward the goal. Claude Code starts at most three idle check-ins per goal between your prompts. In the third idle check-in, Claude Code says that idle check-ins are paused until you send another prompt. Before v2.1.246, idle check-ins were uncapped. Idle check-ins require Claude Code v2.1.236 or later.

Before v2.1.239, only idle check-ins backed off this way; a check-in delivered at a turn end recurred at the first interval.

To change the first interval, set [`CLAUDE_CODE_GOAL_CHECKIN_MINUTES`](/docs/en/env-vars). Claude Code uses your value in place of the 30-minute interval and scales the later intervals with it. Set it to `0` to turn off check-ins and [automatic retries](#other-errors-retry-or-pause-the-goal).
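
To see how a custom value scales the schedule, here is a minimal sketch of the doubling and its four-times cap. The `checkin_wait` helper is hypothetical, and it assumes the variable holds a whole number of minutes.

```bash
# Hypothetical helper: minutes of waiting before check-in number $1 is due.
# Assumption: CLAUDE_CODE_GOAL_CHECKIN_MINUTES is a whole number.
checkin_wait() {
  local base="${CLAUDE_CODE_GOAL_CHECKIN_MINUTES:-30}" factor

  if [ "$base" -eq 0 ]; then
    echo "off"
    return 0
  fi

  # The wait doubles each time and is capped at four times the first interval.
  case "$1" in
    1) factor=1 ;;
    2) factor=2 ;;
    *) factor=4 ;;
  esac
  echo $((base * factor))
}

# With the variable unset, prints 30, 60, 120, 120 on separate lines.
for n in 1 2 3 4; do checkin_wait "$n"; done
```

With the variable set to `10`, the same rule gives waits of 10, 20, 40, and 40 minutes.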

Check-ins require Claude Code v2.1.234 or later.

### Evaluation model and cost

To evaluate on a different model, set [`ANTHROPIC_DEFAULT_HAIKU_MODEL`](/docs/en/model-config#environment-variables).

> [!WARNING]
>
> Claude Code reads `ANTHROPIC_DEFAULT_HAIKU_MODEL` everywhere it uses the small fast model, not only for `/goal` evaluation. When you set it, Claude Code also resolves the [`haiku` alias](/docs/en/model-config#model-aliases) to that model and runs session title generation and some other background tasks on it.
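
One way to limit that side effect is to set the variable for a single invocation instead of exporting it. This is a sketch: the `run_goal_with_evaluator` function is hypothetical, and the model ID is whatever your provider accepts.

```bash
# Hypothetical wrapper: $1 is a model ID, $2 is the goal condition.
# The variable is set only for this claude invocation, so other sessions
# keep their usual small fast model.
run_goal_with_evaluator() {
  ANTHROPIC_DEFAULT_HAIKU_MODEL="$1" claude -p "/goal $2" --permission-mode auto
}
```

Within that invocation, the override still applies to every use of the small fast model.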

The evaluator runs on whichever provider your session is configured for. It does not call tools, so it can only judge what Claude has already surfaced in the conversation.

> [!NOTE]
>
> Evaluation tokens are billed in addition to main-turn spend.

## Requirements

Claude Code makes `/goal` available under the same [workspace trust rule as hooks in settings files](/docs/en/permissions#what-runs-before-you-trust-a-folder), because the evaluator is part of the hooks system. `/goal` is also unavailable when [`disableAllHooks`](/docs/en/hooks#disable-or-remove-hooks) is `true` after settings precedence applies, or when [`allowManagedHooksOnly`](/docs/en/settings-reference#allowmanagedhooksonly) is set in managed settings.
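
If `/goal` is unavailable, a quick text search can show which settings files mention either key. This is a rough sketch: the `find_hook_blockers` helper is hypothetical, the file paths are assumed defaults, and it doesn't apply settings precedence, so treat a match as a lead rather than a verdict.

```bash
# Hypothetical helper: print lines that set either key to true.
# Assumption: the key and its value sit on the same line.
find_hook_blockers() {
  local file
  for file in "$@"; do
    [ -f "$file" ] || continue  # skip files that don't exist
    grep -HnE '"(disableAllHooks|allowManagedHooksOnly)"[[:space:]]*:[[:space:]]*true' "$file" || true
  done
}

# Assumed locations for user, project, and local settings.
find_hook_blockers ~/.claude/settings.json .claude/settings.json .claude/settings.local.json
```

Pass the path of your managed settings file as another argument to check `allowManagedHooksOnly`.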

## See also

* [Run a prompt repeatedly with `/loop`](/docs/en/scheduled-tasks#run-a-prompt-repeatedly-with-%2Floop): re-run on a time interval instead of toward a condition
* [Prompt-based hooks](/docs/en/hooks-guide#prompt-based-hooks): write your own Stop hook when you need custom evaluation logic
* [Auto mode](/docs/en/auto-mode-config): approve tool calls automatically so each goal turn runs unattended
* [Scheduling comparison](/docs/en/scheduled-tasks#compare-scheduling-options): run work on a schedule, independently of any open session