# Run Claude Code programmatically
Source: https://code.claude.com/docs/en/headless

Use the Agent SDK to run Claude Code programmatically from the CLI, Python, or TypeScript.

The [Agent SDK](/docs/en/agent-sdk/overview) gives you the same tools, agent loop, and context management that power Claude Code. It's available as a CLI for scripts and CI/CD, or as [Python](/docs/en/agent-sdk/python) and [TypeScript](/docs/en/agent-sdk/typescript) packages for full programmatic control.

To run Claude Code in non-interactive mode, pass `-p` with your prompt and the [CLI options](/docs/en/cli-reference) you need:

```bash theme={null}
claude -p "Find and fix the bug in auth.py" --allowedTools "Read,Edit,Bash"
```

This page covers using the Agent SDK via the CLI (`claude -p`). For the Python and TypeScript SDK packages with structured outputs, tool approval callbacks, and native message objects, see the [full Agent SDK documentation](/docs/en/agent-sdk/overview).

## Basic usage

Add the `-p` (or `--print`) flag to any `claude` command to run it non-interactively. Not every [CLI option](/docs/en/cli-reference) combines with `-p`. If you pass `--bg`, or `--cloud` with a task description, Claude Code rejects the command with an error that names the conflict. If you pass `--cloud` with a session ID and `-p`, Claude Code instead [queues a message into that cloud session](/docs/en/claude-code-on-the-web#send-follow-ups-from-the-cli) and exits. Options you'll often combine with `-p` include:

* `--continue` for [continuing conversations](#continue-conversations)
* `--allowedTools` for [auto-approving tools](#auto-approve-tools)
* `--output-format` for [structured output](#get-structured-output)

This example asks Claude a question about your codebase and prints the response:

```bash theme={null}
claude -p "What does the auth module do?"
```

Claude Code exits with code 0 on success and a non-zero code when the run fails. If you pass an invalid flag, Claude Code reports the error to stderr before the run starts. Some failures inside the run, such as missing authentication, print as the result on stdout.
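
Because some failures print on stdout, a script should branch on the exit code before it treats the output as an answer. The following is a minimal sketch of that check; the `ask_claude` helper name is hypothetical:

```bash
# Hypothetical helper: print Claude's answer only when the run succeeds
ask_claude() {
  local output rc=0
  output=$(claude -p "$1") || rc=$?
  if [ "$rc" -ne 0 ]; then
    # The failure text may be in stdout, so forward it to stderr
    printf 'claude failed with code %s: %s\n' "$rc" "$output" >&2
    return "$rc"
  fi
  printf '%s\n' "$output"
}
```

Call it as `ask_claude "What does the auth module do?" > answer.txt`. On failure, `answer.txt` stays empty and the helper returns the original exit code.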

### Start faster with bare mode

Add `--bare` to reduce startup time by skipping auto-discovery of your hooks, skills, custom commands, [subagents](/docs/en/sub-agents), MCP servers, auto memory, and CLAUDE.md. Without it, `claude -p` discovers and loads them as an interactive session would, including anything configured in the working directory or `~/.claude`.

In bare mode, Claude Code still reads settings files and their [permission rules](/docs/en/permissions#what-runs-before-you-trust-a-folder), but a hook in `~/.claude/settings.json` or an MCP server in the project's `.mcp.json` won't run. A directory you name with `--add-dir` is a special case: bare mode loads skills from its `.claude/skills/` folder, but still skips its `.claude/commands/` and `.claude/agents/` folders. [Skills from additional directories](/docs/en/skills#skills-from-additional-directories) covers what does and doesn't load.

> [!WARNING]
>
> If you omit `--bare`, `claude -p` runs the hooks in a project's `.claude/settings.json` and connects the MCP servers in its `.mcp.json`, even in a folder you've never trusted. You see no workspace trust dialog and no per-server approval prompt. To limit what a repository can run in a `-p` session, see [What runs before you trust a folder](/docs/en/permissions#what-runs-before-you-trust-a-folder).

This example runs a one-off summarization task in bare mode and pre-approves the Read tool so the call completes without a permission prompt. Set `ANTHROPIC_API_KEY` before running it, because bare mode doesn't use your subscription login:

```bash theme={null}
claude --bare -p "Summarize README.md" --allowedTools "Read"
```

To use the Anthropic API in bare mode, set `ANTHROPIC_API_KEY` in the environment, with a key created in the [Claude Console](https://platform.claude.com), or supply an `apiKeyHelper` in the `--settings` JSON. In this mode, Claude Code doesn't use your claude.ai login, your Console login, or the [`CLAUDE_CODE_OAUTH_TOKEN`](/docs/en/authentication#generate-a-long-lived-token) variable. Amazon Bedrock, Google Cloud's Agent Platform, and Microsoft Foundry continue to read their own provider credentials as usual.

In bare mode, Claude has access to the Bash, file read, and file edit tools. Pass any other context you need with a flag:

| To load | Use |
| - | - |
| System prompt additions | `--append-system-prompt`, `--append-system-prompt-file` |
| Settings | `--settings <file-or-json>` |
| MCP servers | `--mcp-config <file-or-json>` |
| [Custom agents](/docs/en/sub-agents#choose-the-subagent-scope) | `--agents <file-or-json>` |
| A plugin | `--plugin-dir <path>`, `--plugin-url <url>` |

Hooks still don't run in bare mode when you pass them with `--settings`, or in the [`hooks/hooks.json`](/docs/en/plugins/components#hooks) or [`hooks` manifest key](/docs/en/plugins/manifest-reference#hooks) of a plugin you load with a flag. [Agent SDK hook callbacks](/docs/en/agent-sdk/hooks) don't run either. Don't use bare mode for a run that needs these hooks.
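
You can combine several of the context flags in one bare run. The following is a minimal sketch, assuming you authenticate with `ANTHROPIC_API_KEY` rather than an `apiKeyHelper` or a cloud provider. The `review_bare` name and the three files under `ci/` are hypothetical:

```bash
# Hypothetical helper: a bare run that loads its context from explicit flags
review_bare() {
  # Assumption: the Anthropic API key is the credential for this run
  if [ -z "${ANTHROPIC_API_KEY:-}" ]; then
    echo "Set ANTHROPIC_API_KEY before a bare run" >&2
    return 1
  fi
  # The ci/ paths are hypothetical placeholders for your own files
  claude --bare -p "$1" \
    --append-system-prompt-file ci/review-rules.md \
    --settings ci/claude-settings.json \
    --mcp-config ci/mcp.json \
    --allowedTools "Read"
}
```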

Bare mode also limits what happens while the session runs:

* **MCP servers**: only servers supplied on the command line connect, for example with `--mcp-config`. In an interactive session, Claude Code also skips the automatic IDE connection unless you pass `--ide`.
* **System reminders**: Claude receives your prompts and the tool results without the [system reminders](/docs/en/glossary#system-reminder) Claude Code would add alongside them. For example, Claude isn't told when a file it edited earlier changes on disk, and it doesn't get the list of available skills, including skills from an `--add-dir` folder.
* **Background tasks**: Claude can't run background commands or background subagents, and the other features that [`CLAUDE_CODE_DISABLE_BACKGROUND_TASKS`](/docs/en/env-vars) turns off are off too. A command that reaches its [timeout](/docs/en/tools-reference#timeout-and-output-limits) stops instead of [moving to the background](/docs/en/tools-reference#background-commands).

Before v2.1.286, these limits held only partly: an interactive `--bare` session connected the MCP servers that a normal session would, every `--bare` session sent system reminders, and background tasks stayed available.

> [!NOTE]
>
> `--bare` is the recommended mode for scripted and SDK calls that don't need hooks, and will become the default for `-p` in a future release.

### Background tasks at exit

After Claude finishes its turn and stdin has closed, a `claude -p` run can stay open to wait for background work that Claude started.

By default, Claude Code stops background work 10 minutes after Claude's most recent turn and discards that work's partial results. Work can continue past this 10-minute cap while a [self-paced `/loop` wakeup](/docs/en/scheduled-tasks#let-claude-choose-the-interval) is pending or a [background command](/docs/en/tools-reference#background-commands) from the main conversation is running. To change the cap, set [`CLAUDE_CODE_PRINT_BG_WAIT_CEILING_MS`](/docs/en/env-vars) in milliseconds, or to `0` for no cap.

How long the run waits depends on the kind of work, such as background commands, subagents and workflows, Monitor watches, and pending `/loop` wakeups:

* **[Background commands](/docs/en/tools-reference#background-commands)**: for a command that the main conversation started, for example a dev server or a watch build, the run waits until the command exits or reaches its [time limit](/docs/en/tools-reference#time-limit-for-background-commands). Claude then takes one more turn with the outcome. While the command runs, the 10-minute cap doesn't end the wait.
* **Background [subagents](/docs/en/sub-agents) and workflows**: the run stays open until each one finishes or the 10-minute cap ends the wait.
* **[Monitor](/docs/en/tools-reference#monitor-tool) watches**: the run waits until the watch times out or the 10-minute cap ends the wait, whichever comes first. While it waits, Claude keeps responding to what the watch reports. By default, a watch times out five minutes after Claude starts it.
* **Pending wakeups**: if you use the default `--input-format text`, Claude Code waits for each [self-paced `/loop` wakeup](/docs/en/scheduled-tasks#let-claude-choose-the-interval) that Claude schedules. Wakeups continue until the [loop ends](/docs/en/scheduled-tasks#stop-a-loop), even past the 10-minute cap. To cap other background work while a wakeup is pending, set `CLAUDE_CODE_PRINT_BG_WAIT_CEILING_MS` explicitly, for example to `600000` for 10 minutes.

When stderr is a terminal and the run has waited five seconds, Claude Code prints a line to stderr that starts with `Waiting for background work to finish` and names the work. With [`json` or `stream-json` output](#get-structured-output), the line prints only when stdout isn't a terminal, so the JSON your script reads never carries it.

Background work can also stop before it finishes or times out, as in these cases:

* **Closed stdout**: if your program passes the `--input-format stream-json` flag and closes both stdin and stdout, background commands and Monitor watches can stop, with `Nothing reads the output any more` on stderr. To let them finish, keep reading stdout until the run exits.
* **Budget cap**: if you set a [`--max-budget-usd`](/docs/en/cli-reference#cli-flags) cap and the run reaches it, Claude Code stops the remaining background work instead of waiting.

#### Read answers when background work starts another turn

When background work starts another turn, the `result` field in `json` output contains only the last turn's text. On Claude Code v2.1.353 or later, the `earlier_results` array lists Claude's answers from earlier turns as strings, oldest first. Claude Code includes the array only when Claude answered in an earlier turn.

This command uses [jq](https://jqlang.org/) to print the earlier answers, then the last turn's text:

```bash theme={null}
claude -p "Run the test suite in the background and report the result" \
  --allowedTools "Bash" \
  --output-format json \
  | jq -r '.earlier_results[]?, .result'
```

With the default `text` output, Claude Code prints each turn's result. Before v2.1.295, it printed only the last turn's result.

#### Check whether `claude -p` stopped waiting for a subagent

If a `claude -p` run exits with code 0 but its answer is missing a background subagent's work, check stderr for a line that starts with `Background tasks still running`. That line means that Claude Code reached the [10-minute cap on waiting for background work](#background-tasks-at-exit) and stopped the work that the line names.

To make the run wait longer, raise the [`CLAUDE_CODE_PRINT_BG_WAIT_CEILING_MS`](/docs/en/env-vars) environment variable, for example `CLAUDE_CODE_PRINT_BG_WAIT_CEILING_MS=1800000 claude -p "<prompt>"` for 30 minutes.
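
A script can raise the cap and also turn the stderr line into a failure, so a partial answer doesn't pass as a success. The following is a minimal sketch; the `run_and_check_wait` name is hypothetical:

```bash
# Hypothetical helper: fail when the run stopped waiting for background work
run_and_check_wait() {
  local errfile rc=0
  errfile=$(mktemp)
  # Raise the cap to 30 minutes for this run only
  CLAUDE_CODE_PRINT_BG_WAIT_CEILING_MS=1800000 claude -p "$1" 2>"$errfile" || rc=$?
  cat "$errfile" >&2
  # Check stderr for the line that means the run reached the cap
  if [ "$rc" -eq 0 ] && grep -q '^Background tasks still running' "$errfile"; then
    rc=1
  fi
  rm -f "$errfile"
  return "$rc"
}
```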

#### Give a long subagent command more time

When a subagent's long command [moves to the background](/docs/en/tools-reference#foreground-commands-that-move-to-the-background) at its timeout, a `claude -p` run can exit with code 0 before the command finishes.

To raise the default timeout above the command's run time, set [`BASH_DEFAULT_TIMEOUT_MS`](/docs/en/env-vars), for example `BASH_DEFAULT_TIMEOUT_MS=300000 claude -p "<prompt>"` for five minutes. For a background subagent's command over 10 minutes, also raise the [10-minute cap](#background-tasks-at-exit).
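
Both variables take milliseconds, so it can help to derive them from one value in minutes. The following is a minimal sketch; the `run_long` name and the 10-minute margin added to the cap are assumptions for illustration:

```bash
# Hypothetical helper: run_long <minutes> <prompt>
run_long() {
  local ms=$(( $1 * 60 * 1000 ))
  # Assumption: a 10-minute margin keeps the wait cap above the command timeout
  BASH_DEFAULT_TIMEOUT_MS="$ms" \
  CLAUDE_CODE_PRINT_BG_WAIT_CEILING_MS="$(( ms + 600000 ))" \
    claude -p "$2"
}
```

For example, `run_long 20 "<prompt>"` sets the timeout to `1200000` and the cap to `1800000`.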

#### MCP work when a non-interactive run ends

A `claude -p` run doesn't wait for MCP work in the background:

* **[MCP tasks](/docs/en/mcp#mcp-tasks-that-run-on-the-server)**: on a remote server, the job keeps running. To follow it again, [resume that session](/docs/en/mcp#exit-clear-or-resume-while-an-mcp-task-runs), but not as a one-shot `claude -p "<prompt>"` run.
* **MCP calls moved to the background by [automatic backgrounding](/docs/en/mcp#automatic-backgrounding-of-long-tool-calls)**: the call's result is lost.

### Stop a run with SIGTERM

If you stop a `claude -p` run with SIGTERM, for example with `kill` or from a process supervisor, Claude Code exits with code 143. Claude Code leaves the turn that was in progress unfinished and records no result for it. To end the turn instead, send SIGINT, or call the Agent SDK's `interrupt()`, before you stop the process.

On SIGTERM, Claude Code terminates the process tree of any Bash command that is still running. Claude Code then runs [`SessionEnd` hooks](/docs/en/hooks#sessionend) and exits. While exiting, Claude Code starts no new tool call, sends no new model request, and runs no hook other than `SessionEnd`. If the run was in the middle of a command or waiting on a permission prompt when the signal arrived, Claude Code handles that step as follows:

* **Running a command**: Claude Code records the command as killed in the session.
* **Waiting for an answer to a permission prompt**: if you send SIGTERM to the process, Claude Code leaves the prompt unanswered. If your program closes the session through the Agent SDK, the SDK ends Claude Code's input before sending any signal, and Claude Code cancels the prompt as soon as the input ends.

When you [resume the session](#continue-conversations), Claude Code leaves the interrupted turn as it is, and your next prompt drives the conversation. To have Claude Code continue the interrupted turn on resume instead, set [`CLAUDE_CODE_RESUME_INTERRUPTED_TURN=1`](/docs/en/env-vars).
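
A script that enforces its own deadline can use exit code 143 to tell a SIGTERM stop from other failures. The following is a minimal sketch, assuming the GNU coreutils `timeout` command is available; the `run_with_deadline` name is hypothetical:

```bash
# Hypothetical helper: run_with_deadline <seconds> <prompt>
run_with_deadline() {
  local rc=0
  # Assumption: GNU timeout, which sends SIGTERM by default.
  # --preserve-status returns claude's exit code instead of 124.
  timeout --preserve-status "$1" claude -p "$2" </dev/null || rc=$?
  if [ "$rc" -eq 143 ]; then
    echo "Stopped by SIGTERM; the turn in progress has no recorded result" >&2
  fi
  return "$rc"
}
```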

### If the working directory is deleted

If the working directory of a `claude -p` or Agent SDK session is deleted mid-session, the session keeps running. When a turn starts while the directory is missing, Claude Code emits a [warning message](/docs/en/agent-sdk/typescript#sdkinformationalmessage) in `stream-json` output, and shell commands fail until the directory exists again.

### If a sandboxed command can't find your credentials

With the [Bash sandbox](/docs/en/sandboxing) on, commands such as `aws` or an SSH-signed `git commit` can fail in a `claude -p` run. In Claude Code v2.1.341 or later, the sandbox [hides common credential locations by default](/docs/en/sandbox-reference#credentials-hidden-by-default). If [retrying the command outside the sandbox](/docs/en/sandbox-setup#the-unsandboxed-retry-escape-hatch) needs approval and nobody is there to give it, the retry is denied.

To give the command access to your credentials, follow [A command says you aren't logged in](/docs/en/sandbox-troubleshooting#a-command-says-you-arent-logged-in) on the machine that runs the script.

## Examples

These examples highlight common CLI patterns. Where a command names a file such as `auth.py` or `build-error.txt`, substitute a file from your own project. In CI or other scripted environments, add [`--bare`](#start-faster-with-bare-mode) so Claude Code starts without loading your hooks, auto memory, or `CLAUDE.md`.

### Pipe data through Claude

Non-interactive mode reads stdin, so you can pipe data in and redirect the response out.

This example pipes a build log into Claude and writes the explanation to a file:

```bash theme={null}
cat build-error.txt | claude -p 'concisely explain the root cause of this build error' > output.txt
```

With `--output-format json`, the response payload includes `total_cost_usd` and a per-model cost breakdown, so scripted callers can track spend without consulting the [usage dashboard](/docs/en/costs). When you continue an earlier conversation with `--continue` or `--resume`, the run reports the total for the whole conversation, [earlier runs' spend included](/docs/en/agent-sdk/cost-tracking#accumulate-costs-across-multiple-calls). The total and the per-model breakdown are both [client-side estimates](/docs/en/agent-sdk/cost-tracking) and can differ from your actual bill.
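
One way to track spend is to log the estimate from each run while still printing the answer. The following is a minimal sketch, assuming [jq](https://jqlang.org/) is installed; the `ask_and_log_cost` name and the log file argument are hypothetical:

```bash
# Hypothetical helper: ask_and_log_cost <prompt> <log-file>
ask_and_log_cost() {
  local response
  response=$(claude -p "$1" --output-format json) || return
  # Append this run's estimated cost, one value per line
  printf '%s\n' "$response" | jq -r '.total_cost_usd' >> "$2"
  printf '%s\n' "$response" | jq -r '.result'
}
```

Summing the logged values works here because each call starts a new conversation. With `--continue` or `--resume`, a sum would count earlier spend more than once.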

> [!NOTE]
>
> Piped stdin is capped at 10 MB. If you exceed the cap, Claude Code prints an error and exits with a non-zero status. To work with larger inputs, write the content to a file and reference the file path in your prompt instead of piping it.

If Claude Code can't read stdin, for example because the process that started it disconnected its end, Claude Code prints a warning to stderr and continues with the prompt from the command line.
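
To stay under the stdin cap, a script can choose between piping a file and naming it in the prompt. The following is a minimal sketch; the `explain_log` name is hypothetical, and reading the cap as 10,000,000 bytes is a conservative assumption:

```bash
# Hypothetical helper: pipe small logs, reference large logs by path
explain_log() {
  local file="$1"
  local limit=10000000 # Assumption: the cap read as decimal megabytes
  if [ "$(wc -c < "$file")" -le "$limit" ]; then
    cat "$file" | claude -p 'concisely explain the root cause of this build error'
  else
    # Claude reads the file itself, so pre-approve the Read tool
    claude -p "concisely explain the root cause of the build error in $file" \
      --allowedTools "Read"
  fi
}
```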

### Add Claude to a build script

You can wrap a non-interactive call in a script to use Claude as a project-specific linter or reviewer.

This `package.json` script pipes the diff against `main` into Claude and asks it to report typos. Piping the diff means Claude doesn't need Bash permission to read it, and the escaped double quotes keep the script portable to Windows:

```json theme={null}
{
  "scripts": {
    "lint:claude": "git diff main | claude -p \"you are a typo linter. for each typo in this diff, report filename:line on one line and the issue on the next. return nothing else.\""
  }
}
```

Run it with `npm run lint:claude`.

### Get structured output

Use `--output-format` to control how responses are returned:

* `text` (default): plain text output
* `json`: structured JSON with result, session ID, and metadata
* `stream-json`: newline-delimited JSON for real-time streaming

This example returns a project summary as JSON with session metadata, with the text result in the `result` field:

```bash theme={null}
claude -p "Summarize this project" --output-format json
```

To avoid treating an error as Claude's answer, check the `is_error` field before you use the `result` field. If an [API error](/docs/en/agent-sdk/agent-loop#handle-the-result) such as a failed sign-in or a rate limit ends the run, `is_error` is `true` but the `subtype` field is still `"success"`, so `subtype` alone doesn't tell you the run succeeded.
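
The following is a minimal sketch of that check, assuming [jq](https://jqlang.org/) is installed and that a successful response sets `is_error` to `false`; the `answer_or_fail` name is hypothetical:

```bash
# Hypothetical helper: print result only when is_error is false
answer_or_fail() {
  local response
  # Keep the output even if the run fails, so it can be reported below
  response=$(claude -p "$1" --output-format json) || true
  # Assumption: successful responses carry "is_error": false
  if [ "$(printf '%s\n' "$response" | jq -r '.is_error')" = "false" ]; then
    printf '%s\n' "$response" | jq -r '.result'
  else
    printf '%s\n' "$response" >&2
    return 1
  fi
}
```

Testing for `false` rather than `true` means that empty or non-JSON output also counts as a failure.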

The `result` field can contain a short follow-up when [background work](#background-tasks-at-exit) starts another turn. In Claude Code v2.1.353 or later, look for Claude's earlier answer in the [`earlier_results`](#read-answers-when-background-work-starts-another-turn) array.

To get output conforming to a specific schema, use `--output-format json` with `--json-schema` and a [JSON Schema](https://json-schema.org/) definition. The response includes metadata about the request (session ID, usage, etc.) with the structured output in the `structured_output` field.

This example extracts function names and returns them as an array of strings:

```bash theme={null}
claude -p "Extract the main function names from auth.py" \
  --output-format json \
  --json-schema '{"type":"object","properties":{"functions":{"type":"array","items":{"type":"string"}}},"required":["functions"]}'
```

If the value isn't a valid JSON Schema, `claude` exits with `Error: --json-schema is not a valid JSON Schema` followed by the validator's diagnostic. Claude Code accepts schemas that use the `format` keyword, such as `"format": "email"`, but treats `format` as an annotation and doesn't enforce it.

If a run ends without valid structured output, for example because Claude declined the request, the response has no `structured_output` field. Before your script uses `structured_output`, check that the field is present.
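
The following is a minimal sketch of that presence check, reusing the function-names schema and assuming [jq](https://jqlang.org/) is installed; the `list_functions` name is hypothetical:

```bash
# Hypothetical helper: print one function name per line, or fail
list_functions() {
  local schema='{"type":"object","properties":{"functions":{"type":"array","items":{"type":"string"}}},"required":["functions"]}'
  # jq's error() makes the pipeline exit non-zero when the field is missing
  claude -p "Extract the main function names from $1" \
    --output-format json \
    --json-schema "$schema" \
    | jq -r 'if has("structured_output")
             then .structured_output.functions[]
             else error("no structured_output in response") end'
}
```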

> [!TIP]
>
> Use a tool like [jq](https://jqlang.org/) to parse the response and extract specific fields:
>
> ```bash theme={null}
> # Extract the text result
> claude -p "Summarize this project" --output-format json | jq -r '.result'
>
> # Extract structured output
> claude -p "Extract function names from auth.py" \
>   --output-format json \
>   --json-schema '{"type":"object","properties":{"functions":{"type":"array","items":{"type":"string"}}},"required":["functions"]}' \
>   | jq '.structured_output'
> ```

### Stream responses

Use `--output-format stream-json` with `--verbose` and `--include-partial-messages` to receive tokens as they're generated. Each line is a JSON object representing an event:

```bash theme={null}
claude -p "Explain recursion" --output-format stream-json --verbose --include-partial-messages
```

Find each [`result` message](/docs/en/agent-sdk/typescript#sdkresultmessage) by its `type` field rather than by its position in the stream, because a message such as a task notification can follow a result and start another turn. A successful `result` message holds any final response text, the running cost total, and session metadata.
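
The following is a minimal sketch of a filter that selects on `type`, assuming [jq](https://jqlang.org/) is installed and that the response text is in the message's `result` field, as it is in `json` output; the `collect_results` name is hypothetical:

```bash
# Hypothetical filter: read stream-json on stdin, print each turn's final text
collect_results() {
  # Assumption: the text is in .result; messages without it print nothing
  jq -r 'select(.type == "result") | .result // empty'
}
```

Pipe the stream into it, for example `claude -p "Explain recursion" --output-format stream-json --verbose | collect_results`.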

If your program reads the stream slowly, Claude Code waits up to 30 seconds for queued output to drain before exiting.

The following example uses [jq](https://jqlang.org/) to filter for text deltas and display only the streaming text. The `-r` flag outputs raw strings (no quotes), and `-j` omits the newline after each output so tokens stream continuously:

```bash theme={null}
claude -p "Write a poem" --output-format stream-json --verbose --include-partial-messages | \
  jq -rj 'select(.type == "stream_event" and .event.delta.type? == "text_delta") | .event.delta.text'
```

For programmatic streaming with callbacks and message objects, see [Stream responses in real-time](/docs/en/agent-sdk/streaming-output) in the Agent SDK documentation.

#### Follow subagent messages

Messages from [subagents](/docs/en/sub-agents) and from skills that [run in a subagent](/docs/en/skills#run-skills-in-a-subagent) appear in the stream as `assistant` and `user` messages. Their `parent_tool_use_id` field says which run each one belongs to. Messages from the main conversation carry `null` in that field.

The first message from a forked skill, or from a [foreground](/docs/en/sub-agents#run-subagents-in-foreground-or-background) subagent other than a [fork](/docs/en/sub-agents#fork-the-current-conversation), is a `user` message with the subagent's prompt or the skill's content. After that first message, Claude Code emits:

* **By default**: the run's `tool_use` and `tool_result` blocks.
* **With [`--forward-subagent-text`](/docs/en/cli-reference#cli-flags) or [`CLAUDE_CODE_FORWARD_SUBAGENT_TEXT`](/docs/en/env-vars)**: the run's text and thinking blocks too, so you can reconstruct each run's transcript.

When you enable either option, Claude Code forwards messages from [subagents at every nesting depth](/docs/en/sub-agents#let-subagents-spawn-their-own-subagents), whether each one was spawned with the Agent tool or started as a forked skill. In `parent_tool_use_id`, the nested subagent's messages carry the ID of the Agent or Skill tool call that started it, so you can rebuild the full nesting tree by following those IDs.

A run that Claude starts with a tool call carries that tool call's ID. A forked skill that you start by passing `/<skill-name>` as the prompt has no tool call, so its messages carry a `forked-command-` value instead and arrive after it finishes.

The following table lists ways a run starts, with the `parent_tool_use_id` value and when messages arrive:

| How the run starts | `parent_tool_use_id` | When its messages arrive |
| :- | :- | :- |
| Claude calls the Agent tool from the main conversation | The ID of that Agent `tool_use` block | While the subagent works |
| Claude calls the Skill tool for a forked skill from the main conversation | The ID of that Skill `tool_use` block | While the forked skill works |
| You pass `/<skill-name>` as the prompt | A value that starts with `forked-command-` | Together and in order after the forked skill finishes |

For a forked skill started from the prompt, match `parent_tool_use_id` on the `forked-command-` prefix, because the name after it can differ from the one you typed.
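
The three kinds of `parent_tool_use_id` value can be turned into a label for each message. The following is a minimal sketch, assuming [jq](https://jqlang.org/) is installed; the `label_messages` name and the `main`, `prompt-skill`, and `tool:` labels are hypothetical:

```bash
# Hypothetical filter: read stream-json on stdin, print "<origin> <type>"
label_messages() {
  # The origin labels are arbitrary names chosen for this example
  jq -r 'select(.type == "assistant" or .type == "user")
    | .parent_tool_use_id as $p
    | (if $p == null then "main"
       elif ($p | startswith("forked-command-")) then "prompt-skill"
       else "tool:" + $p end) + " " + .type'
}
```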

If some of these messages are missing from your stream, check your Claude Code version against these minimums:

* **A forked skill that Claude starts with the Skill tool from the main conversation**: v2.1.86 or later for its `tool_use` and `tool_result` blocks, and v2.1.265 or later for its first `user` message and its text and thinking blocks
* **Messages of subagents that a forked skill spawns, and of forked skills started inside a subagent or another forked skill**: v2.1.275 or later
* **Messages of a forked skill you start by passing `/<skill-name>` as the prompt**: v2.1.287 or later

#### Handle API retries

When an API request fails with a retryable error, Claude Code emits a `system/api_retry` event before retrying. On v2.1.246 or later, when a `401` or `403` rejects an [`apiKeyHelper`](/docs/en/settings-reference#apikeyhelper) credential, Claude Code makes the first two retries quietly with no event, then emits the event as usual from the third consecutive retry onward. The quiet retries still count toward `attempt`. You can use the event to show retry progress in your own interface.

| Field | Type | Description |
| - | - | - |
| `type` | `"system"` | message type |
| `subtype` | `"api_retry"` | identifies this as a retry event |
| `attempt` | integer | current attempt number, starting at 1 |
| `max_retries` | integer | total retries permitted for this failure's cause |
| `retry_delay_ms` | integer | milliseconds until the next attempt |
| `error_status` | integer or null | HTTP status code of the failed attempt, or `null` when the attempt got no HTTP response from the API |
| `no_response` | object, optional | present only when the failed attempt got [no response headers in time](/docs/en/errors#no-response-from-api). `waited_ms` is how long that attempt waited and `retry_wait_ms` is how long the retry will wait. Requires Claude Code v2.1.261 or later |
| `usage_limit` | object, optional | present only while the retry waits for a [usage limit](/docs/en/errors#youve-hit-your-session-limit) to reset, with [`CLAUDE_CODE_RETRY_WATCHDOG`](/docs/en/errors#tune-retry-behavior) set. `resets_at` is the reset time in Unix seconds. The optional `rate_limit_type` names the limit, such as `seven_day`. Requires Claude Code v2.1.348 or later |
| `error` | string | error category: `authentication_failed`, `oauth_org_not_allowed`, `account_on_hold`, `billing_error`, `rate_limit`, `overloaded`, `invalid_request`, `model_not_found`, `server_error`, `max_output_tokens`, `cloud_credential_error`, or `unknown` |
| `uuid` | string | unique event identifier |
| `session_id` | string | session the event belongs to |
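
These fields are enough for a one-line progress message per retry. The following is a minimal sketch, assuming [jq](https://jqlang.org/) is installed; the `show_retries` name and the message format are hypothetical:

```bash
# Hypothetical filter: read stream-json on stdin, print one line per retry
show_retries() {
  # --unbuffered flushes each line as it arrives; a null error_status prints "none"
  jq -r --unbuffered 'select(.type == "system" and .subtype == "api_retry")
    | "Retry \(.attempt)/\(.max_retries) in \(.retry_delay_ms) ms: \(.error) (HTTP \(.error_status // "none"))"'
}
```

Because quiet retries count toward `attempt`, the first line it prints may not start at 1.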

#### Read session metadata

The `system/init` event reports session metadata including the model, tools, MCP servers, and loaded plugins. It is the first event in the stream unless startup events precede it:

* `plugin_install` events, when [`CLAUDE_CODE_SYNC_PLUGIN_INSTALL`](/docs/en/env-vars) is set.
* [`hook_started`, `hook_progress`, and `hook_response` events](/docs/en/agent-sdk/typescript#sdkhookstartedmessage), while a configured [`SessionStart`](/docs/en/hooks#sessionstart) or [`Setup`](/docs/en/hooks#setup) hook runs. These stream as the hook produces them.

The event also carries an optional `capabilities` array of strings naming the protocol behaviors this Claude Code version implements, such as `interrupt_receipt_v1` or `interrupt_cancel_queued_v1`. Check it to feature-detect instead of comparing version strings, and ignore values you don't recognize. See [`SDKSystemMessage`](/docs/en/agent-sdk/typescript#sdksystemmessage) for the capability list.
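
The following is a minimal sketch of feature detection against a saved stream, assuming [jq](https://jqlang.org/) is installed; the `has_capability` name and the saved file are hypothetical:

```bash
# Hypothetical helper: has_capability <name> <stream-json-file>
has_capability() {
  # capabilities is optional, so treat a missing array as empty
  [ "$(jq -r --arg cap "$1" '
      select(.type == "system" and .subtype == "init")
      | (.capabilities // []) | any(. == $cap)' "$2")" = "true" ]
}
```

Use it as a condition, for example `if has_capability interrupt_receipt_v1 run.jsonl; then echo supported; fi`.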

#### Fail CI when a plugin or MCP server doesn't load

Use the plugin fields in the `system/init` event to catch a plugin that didn't load:

| Field | Type | Description |
| - | - | - |
| `plugins` | array | plugins that loaded successfully, each with `name` and `path` |
| `plugin_errors` | array | plugin load-time errors, each with `plugin`, `type`, and `message`. Includes unsatisfied dependency versions and `--plugin-dir` load failures such as a missing path or invalid archive. The key is omitted when there are no errors |

When a `--plugin-dir` directory or archive itself fails to load, its `plugin_errors` entry includes the resolved absolute path as `path`. Use it to tell which of several `--plugin-dir` values failed. The `path` field requires Claude Code v2.1.283 or later.

Use the MCP server fields the same way. When you pass [`--mcp-config`](/docs/en/cli-reference#cli-flags) with `-p`, Claude Code waits for still-pending servers before running the first turn, up to the [`MCP_TIMEOUT`](/docs/en/env-vars) startup timeout, 30 seconds by default. A remote server with a [cached tool list](/docs/en/agent-sdk/mcp#connection-timing) skips the wait and shows `pending` in `system/init`. In a [self-hosted environment](/docs/en/self-hosted-environments-configuration#connection-timing), a shorter wait applies instead. The wait requires Claude Code v2.1.221 or later.

Claude Code validates each `--mcp-config` entry at startup and skips entries that fail validation, for example a `url` entry with no `type`. The run continues and exits cleanly, so check these fields to catch a server that never loaded:

| Field | Type | Description |
| - | - | - |
| `mcp_servers` | array | MCP servers in the session, each with `name` and `status` |
| `mcp_server_errors` | array | `--mcp-config` entries skipped by config validation, each with `name`, `type`, and `message`. `type` is a skip category such as `unknown_type`, `url_missing_type`, `invalid_config`, or `reserved_name`; treat values you don't recognize as a generic skip. Affected servers are absent from `mcp_servers`. The key is omitted when there are no errors, so a CI gate can fail on a non-empty array |

When you run the command yourself in a terminal, Claude Code also prints a startup warning to stderr, such as `Warning: 1 MCP server skipped due to invalid config:`, followed by the reason for each skipped entry.

When you redirect stderr, or when a program such as a CI runner or an SDK host captures it, Claude Code prints no warning. It reports the skipped entries only in the `mcp_server_errors` field.
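
A CI gate can read both error arrays from the `system/init` event. The following is a minimal sketch, assuming [jq](https://jqlang.org/) is installed and that you saved the `stream-json` output to a file; the `check_init` name is hypothetical:

```bash
# Hypothetical helper: check_init <stream-json-file>
check_init() {
  local errors
  # Both keys are omitted when there are no errors, so default to empty arrays
  errors=$(jq -r 'select(.type == "system" and .subtype == "init")
    | ((.plugin_errors // [])[] | "plugin \(.plugin): \(.message)"),
      ((.mcp_server_errors // [])[] | "mcp \(.name): \(.message)")' "$1") || return
  if [ -n "$errors" ]; then
    printf '%s\n' "$errors" >&2
    return 1
  fi
}
```

This sketch covers load and validation errors only. It doesn't inspect the `status` of entries in `mcp_servers`.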

#### Track plugin installs

When [`CLAUDE_CODE_SYNC_PLUGIN_INSTALL`](/docs/en/env-vars) is set, Claude Code emits `system/plugin_install` events while marketplace plugins install before the first turn. Use these to surface install progress in your own UI.

| Field | Type | Description |
| - | - | - |
| `type` | `"system"` | message type |
| `subtype` | `"plugin_install"` | identifies this as a plugin install event |
| `status` | `"started"`, `"installed"`, `"failed"`, or `"completed"` | `started` and `completed` bracket the overall install; `installed` and `failed` report individual marketplaces |
| `name` | string, optional | marketplace name, present on `installed` and `failed` |
| `error` | string, optional | failure message, present on `failed` |
| `uuid` | string | unique event identifier |
| `session_id` | string | session the event belongs to |
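
The following is a minimal sketch that prints one line per install event, assuming [jq](https://jqlang.org/) is installed; the `show_plugin_installs` name and the output format are hypothetical:

```bash
# Hypothetical filter: read stream-json on stdin, print install progress
show_plugin_installs() {
  # name and error are optional, so drop them from the line when absent
  jq -r --unbuffered 'select(.type == "system" and .subtype == "plugin_install")
    | [.status, .name, .error] | map(select(. != null)) | join(": ")'
}
```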

### Auto-approve tools

To let Claude use tools without a permission prompt, list them with the `--allowedTools` flag. Here's what Claude can do when you list these tools:

* **`Read`, `Edit`, and `Write`**: read, edit, and create files without asking. Exceptions include writes to [protected paths](/docs/en/permission-modes#protected-paths) and reads from [network paths](/docs/en/permissions#network-paths).
* **`Bash`**: run most shell commands without asking. In [auto mode](/docs/en/permission-modes#how-auto-mode-evaluates-actions) and [plan mode](/docs/en/permission-modes#analyze-before-you-edit-with-plan-mode), a classifier model can review them first.

This example runs a test suite and fixes failures with those four tools listed:

```bash theme={null}
claude -p "Run the test suite and fix any failures" \
  --allowedTools "Bash,Read,Edit,Write"
```

Claude can still call tools you didn't list, as long as those calls don't need approval.

In a [Manual mode](/docs/en/permission-modes#available-modes) `claude -p` run, a call that needs approval is denied unless something approves it, such as a [`PermissionRequest` hook](/docs/en/hooks#permissionrequest) or a [`--permission-prompt-tool`](/docs/en/cli-reference#cli-flags). With Claude Code v2.1.302 or later, `claude -p` runs start in Manual mode when [nothing sets a permission mode](/docs/en/permission-modes#which-mode-a-non-interactive-run-starts-in).

#### Set a permission mode for a run

To set a baseline for the whole session instead of listing individual tools, pass a [permission mode](/docs/en/permission-modes) with `--permission-mode`, such as `auto`, `dontAsk`, or `acceptEdits`:

* **`auto`**: a classifier reviews most actions instead of you.
* **`dontAsk`**: Claude Code denies every call that would otherwise prompt, which is useful for locked-down CI runs. A [mod](/docs/en/plugins/mods/overview) you installed can still approve some of those calls. To check which calls a mod can approve, see [Extend permissions with hooks](/docs/en/permissions#precedence-among-rules-hooks-and-mods).

  Most calls that your `--allowedTools` entries cover still run. See [which calls are denied anyway](/docs/en/permission-modes#allow-only-pre-approved-tools-with-dontask-mode).
* **`acceptEdits`**: Claude writes files without a permission prompt, and Claude Code auto-approves common filesystem commands such as `mkdir`, `touch`, `mv`, and `cp`. The [actions no mode auto-approves](/docs/en/permission-modes#actions-no-mode-auto-approves) remain exceptions. Apart from the [read-only command set](/docs/en/permissions#read-only-commands), other shell commands and network requests still need an `--allowedTools` entry or a `permissions.allow` rule. See [what `acceptEdits` auto-approves](/docs/en/permission-modes#auto-approve-file-edits-with-acceptedits-mode).
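
A locked-down CI run might pair `dontAsk` with a short allow list. This sketch assumes a project whose tests run with `npm test`, and the function name `ci_test_report` is hypothetical:

```bash theme={null}
# Hypothetical CI step. Assumes the project's test command is `npm test`.
ci_test_report() {
  # Calls that would prompt are denied; the listed rules are pre-approved.
  claude -p "Run the tests and summarize any failures" \
    --permission-mode dontAsk \
    --allowedTools "Read,Bash(npm test *)"
}
```

Because `Edit` and `Write` aren't listed, Claude can report on failures, but its attempts to change files would be denied.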

This example applies lint fixes with `acceptEdits` as the baseline:

```bash theme={null}
claude -p "Apply the lint fixes" --permission-mode acceptEdits
```
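
If Claude also needs to run the linter, the mode alone doesn't cover that shell command. One way to combine the two flags is sketched here, assuming the project lints with `npm run lint`. The function name `fix_lint` is hypothetical:

```bash theme={null}
# Hypothetical helper. Assumes the project's lint command is `npm run lint`.
fix_lint() {
  # acceptEdits covers file edits; the Bash rule covers the lint command.
  claude -p "Run the linter and apply the fixes" \
    --permission-mode acceptEdits \
    --allowedTools "Bash(npm run lint *)"
}
```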

### Turn off permission prompts in unattended runs

Pass `--permission-prompts none` when nobody is available to answer permission prompts, for example in a scheduled job. The flag matters most when your run has a permission host: an Agent SDK app with a [`canUseTool` callback](/docs/en/agent-sdk/user-input), or an MCP tool you pass with [`--permission-prompt-tool`](/docs/en/cli-reference#cli-flags). Without the flag or the [`permissions.denyInsteadOfPrompting`](/docs/en/settings-reference#permissions-denyinsteadofprompting) setting, your run waits for that host to answer each permission request.

This example runs an unattended task in [auto mode](/docs/en/permission-modes#eliminate-prompts-with-auto-mode):

```bash theme={null}
claude -p "Update the dependency pins and run the tests" --permission-mode auto --permission-prompts none
```

With `--permission-prompts none`, Claude Code settles these cases without asking the host:

* **Permission prompts**: your permission rules and permission mode apply first. A call that still needs approval is denied unless a [`PermissionRequest` hook](/docs/en/hooks#permissionrequest) allows it.
* **Tools that need an answer**: Claude Code removes tools such as [`AskUserQuestion`](/docs/en/tools-reference#askuserquestion-tool-behavior).
* **[MCP elicitation requests](/docs/en/mcp#respond-to-mcp-elicitation-requests)**: the request is cancelled unless an [`Elicitation` hook](/docs/en/hooks#elicitation) answers it.
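
To let one specific call through in such a run, a `PermissionRequest` hook can approve it. This is a minimal sketch of the logic such a hook command could run. The function name and the `npm test` command are hypothetical, and the input field (`tool_input.command`) and output shape are assumptions to check against the hooks reference:

```bash theme={null}
# Hypothetical hook logic: reads the hook's JSON input on stdin.
allow_npm_test() {
  local cmd
  # Assumption: a Bash call carries its command in .tool_input.command.
  cmd=$(jq -r '.tool_input.command // ""') || return 1
  # Exact match only, so chained commands such as "npm test && ..." don't qualify.
  if [ "$cmd" = "npm test" ]; then
    # Assumption: this JSON shape tells Claude Code to allow the call.
    printf '%s\n' '{"hookSpecificOutput":{"hookEventName":"PermissionRequest","decision":{"behavior":"allow"}}}'
  fi
}
```

For any other command the function prints nothing, so the hook gives no approval and the call is denied.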

With `--output-format stream-json`, denials appear as `permission_denied` system messages, and the final result message lists them in `permission_denials`.
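
A scheduled job can save the stream and report what was denied afterward. In this sketch, both function names are hypothetical, and the `tool_name` field on each `permission_denials` entry is an assumption to check against your own output:

```bash theme={null}
# Hypothetical helper: run prompt $2 unattended and save the stream to file $1.
run_unattended() {
  claude -p "$2" \
    --permission-mode auto \
    --permission-prompts none \
    --output-format stream-json --verbose > "$1"
}

# Hypothetical helper: print one tool name per denial in stream file $1.
list_denied_tools() {
  # Assumption: each permission_denials entry has a tool_name field.
  # The ? skips a result message that has no permission_denials array.
  jq -r 'select(.type == "result") | .permission_denials[]? | .tool_name' "$1"
}
```

For example, run `run_unattended run.jsonl "Update the dependency pins"`, then `list_denied_tools run.jsonl` to see which tools might need an allow rule.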

> [!NOTE]
>
> The `--permission-prompts none` flag lasts for one run. To deny calls that would wait on a permission prompt in later runs too, set [`permissions.denyInsteadOfPrompting`](/docs/en/settings-reference#permissions-denyinsteadofprompting) to `true` in your user or managed settings.
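
To set that value from a provisioning script without discarding your other settings, you could merge it in with `jq`. This sketch assumes the dotted setting name maps to a `denyInsteadOfPrompting` key nested under `permissions`, and the function name is hypothetical:

```bash theme={null}
# Hypothetical helper: set the key in the JSON settings file at path $1.
deny_instead_of_prompting() {
  local file=$1 tmp
  mkdir -p "$(dirname "$file")" || return 1
  # Start from an empty object if the file is missing or empty.
  [ -s "$file" ] || printf '{}\n' > "$file"
  tmp=$(mktemp) || return 1
  # Assumption: the setting is nested under the "permissions" object.
  if jq '.permissions.denyInsteadOfPrompting = true' "$file" > "$tmp"; then
    cat "$tmp" > "$file" # copy back only after jq succeeds
    rm -f "$tmp"
  else
    rm -f "$tmp"
    return 1
  fi
}
```

For user settings, run `deny_instead_of_prompting ~/.claude/settings.json`.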

### Create a commit

This example commits your staged changes. The `--allowedTools` flag needs only a `git commit` rule, because `git diff --staged` is a [read-only command](/docs/en/permissions#read-only-commands) that Claude can run without a rule:

```bash theme={null}
claude -p "Look at my staged changes and create an appropriate commit" \
  --allowedTools "Bash(git commit *)"
```

The `--allowedTools` flag uses [permission rule syntax](/docs/en/settings-reference#permission-rule-syntax). With the trailing ` *`, `Bash(git commit *)` matches `git commit` with or without arguments. The space before `*` is important: without it, `Bash(git commit*)` would also match `git commit-tree`.
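
You can see the difference the space makes with ordinary shell patterns. This sketch only approximates the two rules with `case` globs and is not how Claude Code itself matches rules. Both function names are hypothetical:

```bash theme={null}
# Approximates Bash(git commit *): the bare command, or the command plus arguments.
matches_with_space() {
  case "$1" in
    "git commit" | "git commit "*) return 0 ;;
    *) return 1 ;;
  esac
}

# Approximates Bash(git commit*): anything that starts with "git commit".
matches_without_space() {
  case "$1" in
    "git commit"*) return 0 ;;
    *) return 1 ;;
  esac
}

# Compare both patterns against three commands.
for cmd in "git commit" "git commit -m fix" "git commit-tree"; do
  with=no
  without=no
  if matches_with_space "$cmd"; then with=yes; fi
  if matches_without_space "$cmd"; then without=yes; fi
  printf '%-18s with space: %-3s  without space: %s\n' "$cmd" "$with" "$without"
done
```

Both patterns accept the first two commands, and only the pattern without the space accepts `git commit-tree`.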

> [!NOTE]
>
> Command support differs in `-p` mode:
>
> * User-invoked [skills](/docs/en/skills) and custom commands work. To run one, start the prompt with `/skill-name`.
> * [Skills from MCP servers](/docs/en/mcp#requirements-for-skills-from-mcp-servers) aren't supported.
> * Built-in commands that only run in the terminal interface, such as `/login`, aren't available.
> * `/model`, `/effort`, `/fast`, `/color`, and `/rename` accept the value as an argument, for example `/model sonnet`. `/mcp` with no argument prints a text summary of server status. These forms follow each command's [availability notes](/docs/en/commands#all-commands).
> * To change a setting, pass `key=value` to `/config`, for example `/config verbose=true`.
> * `/output-style <style>` switches [output styles](/docs/en/output-styles) and `/output-style` alone lists them. Requires Claude Code v2.1.269 or later.
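
Because a command is simply the start of the prompt, a script can build it like any other string. A minimal sketch, with hypothetical function names:

```bash theme={null}
# Hypothetical helper: join the arguments into one "/command args" prompt.
run_slash() {
  claude -p "/$*"
}

# Hypothetical helper: print MCP server status, then list output styles.
show_setup() {
  run_slash mcp
  run_slash output-style # requires v2.1.269 or later
}
```

For example, `run_slash config verbose=true` sends the prompt `/config verbose=true`.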

### Customize the system prompt

Use `--append-system-prompt` to add instructions while keeping Claude Code's default behavior. This example pipes a PR diff to Claude and instructs it to review for security vulnerabilities. Save it as a shell script, for example `review.sh`:

```bash theme={null}
gh pr diff "$1" | claude -p \
  --append-system-prompt "You are a security engineer. Review for vulnerabilities." \
  --output-format json
```

In the script, `"$1"` stands for the first argument you pass on the command line. Run `bash review.sh 123` and the shell replaces `"$1"` with `123`, so the script fetches the diff for PR 123. Claude Code prints the review as JSON, with the text in the `result` field.
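
To print only the review text, you could extract the `result` field with `jq`. This sketch also stops early if either command fails. The function name `review_pr` is hypothetical:

```bash theme={null}
# Hypothetical helper: print the security review for PR number $1.
review_pr() {
  local diff json
  # Stop if the diff can't be fetched, rather than reviewing empty input.
  diff=$(gh pr diff "$1") || return 1
  if ! json=$(printf '%s\n' "$diff" | claude -p \
    --append-system-prompt "You are a security engineer. Review for vulnerabilities." \
    --output-format json); then
    # Show whatever the failed run printed, and return a non-zero code.
    printf '%s\n' "$json" >&2
    return 1
  fi
  printf '%s\n' "$json" | jq -r '.result'
}
```

Run `review_pr 123` to print the review of PR 123 as plain text.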

See [system prompt flags](/docs/en/cli-reference#system-prompt-flags) for more options, including `--system-prompt`, which fully replaces the default prompt. If you replace the default prompt, the run also starts without the [git status snapshot](/docs/en/settings-reference#includegitinstructions).
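
If your task depends on repository state, one option is to put that state in the prompt yourself. In this sketch, the function name and both prompt texts are hypothetical, and `git status --short` stands in for the built-in snapshot rather than reproducing it:

```bash theme={null}
# Hypothetical helper: summarize uncommitted changes with a custom system prompt.
summarize_changes() {
  local changes
  # A substitute for the snapshot that --system-prompt leaves out.
  changes=$(git status --short) || return 1
  claude -p "Summarize these uncommitted changes:
$changes" \
    --system-prompt "You write release notes. Reply in one short paragraph."
}
```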

### Continue conversations

Use `--continue` to continue the most recent conversation, or `--resume` with a session ID to continue a specific one. On Claude Code v2.1.257 or later, `--continue` opens a [background session](/docs/en/sessions#where-the-session-picker-looks) that has finished, but not one that is still running. This example runs a review, then sends follow-up prompts:

```bash theme={null}
# First request
claude -p "Review this codebase for performance issues"

# Continue the most recent conversation
claude -p "Now focus on the database queries" --continue
claude -p "Generate a summary of all issues found" --continue
```

If you're running multiple conversations, capture the session ID to resume a specific one:

```bash theme={null}
session_id=$(claude -p "Start a review" --output-format json | jq -r '.session_id')
claude -p "Continue that review" --resume "$session_id"
```

You can run the two commands from different directories: Claude Code [finds the session by its ID](/docs/en/sessions#resume-by-session-id-or-name) in any project on this machine.
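
When the two steps run in separate shells, a variable doesn't carry over, so you could store the ID in a file. A minimal sketch, with hypothetical function names and file path:

```bash theme={null}
# Hypothetical helper: start a session and save its ID to file $1.
start_review() {
  local id
  # jq -e exits non-zero if session_id is missing or null.
  id=$(claude -p "Start a review" --output-format json | jq -er '.session_id') || return 1
  printf '%s\n' "$id" > "$1"
}

# Hypothetical helper: resume the session saved in file $1 with prompt $2.
continue_review() {
  local id
  id=$(cat "$1") || return 1
  claude -p "$2" --resume "$id"
}
```

Run `start_review /tmp/review-session` in one directory, then `continue_review /tmp/review-session "Continue that review"` from any other.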

In place of the session ID, you can pass `--resume` the absolute path to a session's `.jsonl` [transcript file](/docs/en/sessions#where-transcripts-are-stored), and Claude Code continues the conversation stored in that file.
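
Since the path needs to be absolute, a script that accepts relative paths can resolve them first. This is a sketch, and the function name `resume_transcript` is hypothetical:

```bash theme={null}
# Hypothetical helper: resume the transcript at path $1 with prompt $2.
resume_transcript() {
  local dir
  if [ ! -f "$1" ]; then
    printf 'No such transcript: %s\n' "$1" >&2
    return 1
  fi
  # Resolve the containing directory to an absolute path.
  dir=$(CDPATH='' cd -- "$(dirname -- "$1")" && pwd) || return 1
  claude -p "$2" --resume "$dir/$(basename -- "$1")"
}
```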

### Change when a session compacts

If you haven't set an auto-compact window, `claude -p` and Agent SDK sessions use `auto`, a window size that Anthropic tunes per model. For the size on current models, see [Compaction near 400K on a 1M model](/docs/en/model-config#compaction-near-400k-on-a-1m-model). To opt out of `auto`, [set the auto-compact window](/docs/en/model-config#set-the-auto-compact-window) in your settings.

## Next steps

* [Agent SDK quickstart](/docs/en/agent-sdk/quickstart): build your first agent with Python or TypeScript
* [CLI reference](/docs/en/cli-reference): all CLI flags and options
* [GitHub Actions](/docs/en/github-actions): use the Agent SDK in GitHub workflows
* [GitLab CI/CD](/docs/en/gitlab-ci-cd): use the Agent SDK in GitLab pipelines