# Automate actions with hooks
Source: https://code.claude.com/docs/en/hooks-guide

Run shell commands automatically when Claude Code edits files, finishes tasks, or needs input. Format code, send notifications, validate commands, and enforce project rules.

Hooks are user-defined shell commands that Claude Code runs at specific points in its lifecycle. They give you deterministic control: certain actions always happen, whether or not the LLM would have chosen to run them. Use hooks to enforce project rules, automate repetitive tasks, and integrate Claude Code with your existing tools.

For decisions that require judgment rather than deterministic rules, you can also use [prompt-based hooks](#prompt-based-hooks) or [agent-based hooks](#agent-based-hooks) that use a Claude model to evaluate conditions.

For other ways to extend Claude Code, see [skills](/docs/en/skills) for giving Claude additional instructions and executable commands, [subagents](/docs/en/sub-agents) for running tasks in isolated contexts, and [plugins](/docs/en/plugins/overview) for packaging extensions to share across projects.

> [!TIP]
>
> This guide covers common use cases and how to get started. For full event schemas, JSON input/output formats, and advanced features like async hooks and MCP tool hooks, see the [Hooks reference](/docs/en/hooks).

## Set up your first hook

To create a hook, add a `hooks` block to a [settings file](#configure-hook-location). This walkthrough creates a desktop notification hook that alerts you whenever Claude is waiting for your input, so you don't have to watch the terminal.

**1. Add the hook to your settings**

Open `~/.claude/settings.json` and add a `Notification` hook. If the file doesn't exist, create it. The example below uses `osascript` for macOS; see [Get notified when Claude needs input](#get-notified-when-claude-needs-input) for Linux and Windows commands.

```json theme={null}
{
  "hooks": {
    "Notification": [
      {
        "matcher": "",
        "hooks": [
          {
            "type": "command",
            "command": "osascript -e 'display notification \"Claude Code needs your attention\" with title \"Claude Code\"'"
          }
        ]
      }
    ]
  }
}
```

If your settings file already has a `hooks` key, add `Notification` as a sibling of the existing event keys rather than replacing the whole object. Each event name is a key inside the single `hooks` object:

```json theme={null}
{
  "hooks": {
    "PostToolUse": [
      {
        "matcher": "Edit|Write",
        "hooks": [{ "type": "command", "command": "f=$(jq -r '.tool_input.file_path') && npx prettier --write --ignore-unknown \"$f\"" }]
      }
    ],
    "Notification": [
      {
        "matcher": "",
        "hooks": [{ "type": "command", "command": "osascript -e 'display notification \"Claude Code needs your attention\" with title \"Claude Code\"'" }]
      }
    ]
  }
}
```
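
If you'd rather not merge the JSON by hand, a small `jq` filter can add the sibling key for you. This is a minimal sketch, assuming `jq` is installed; `add_notification_hook` and the sample settings are hypothetical names for illustration.

```bash
# Hypothetical helper: reads settings JSON on stdin, appends one Notification
# group, and prints the merged JSON. Other event keys are left untouched.
add_notification_hook() {
  jq --arg cmd "$1" \
    '.hooks.Notification += [{matcher: "", hooks: [{type: "command", command: $cmd}]}]'
}

# Made-up settings that already contain a PostToolUse key
existing='{"hooks":{"PostToolUse":[{"matcher":"Edit|Write","hooks":[]}]}}'

echo "$existing" | add_notification_hook "notify-send 'Claude Code' 'Claude Code needs your attention'"
```

Write the result to a temporary file and review it before moving it over `~/.claude/settings.json`. Redirecting straight onto the file you're reading empties it, and running the filter twice adds a second group.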

You can also ask Claude to write the hook for you by describing what you want in the CLI.

**2. Verify the configuration**

Type `/hooks` at the Claude Code prompt to open the hooks browser. Your new hook appears in the list under `Notification`.

**3. Test the hook**

Press `Esc` to return to the CLI. Press `Shift+Tab` until the status bar shows `⏸ manual mode on`, ask Claude to do something that requires permission, then switch away from the terminal. You should receive a desktop notification.

## What you can automate

Hooks let you run code at key points in Claude Code's lifecycle: format files after edits, block commands before they execute, send notifications when Claude needs input, inject context at session start, and more. For the full list of hook events, see the [Hooks reference](/docs/en/hooks#hook-lifecycle).

Each example in this section includes a ready-to-use configuration block that you add to a [settings file](#configure-hook-location).

For a production example of hooks that run a separate model review and feed findings back into the session, see [how the `security-guidance` plugin integrates with Claude Code](/docs/en/security-guidance#how-the-plugin-integrates-with-claude-code).

### Get notified when Claude needs input

Get a desktop notification whenever Claude finishes working and needs your input, so you can switch to other tasks without checking the terminal.

This hook uses the `Notification` event, which Claude Code fires when Claude is waiting for input or permission. See [when each notification type fires](/docs/en/hooks#notification) for the exact timing.

Each tab below uses the platform's native notification command. Add this to `~/.claude/settings.json`:

> [tab] macOS
>
> ```json theme={null}
> {
>   "hooks": {
>     "Notification": [
>       {
>         "matcher": "",
>         "hooks": [
>           {
>             "type": "command",
>             "command": "osascript -e 'display notification \"Claude Code needs your attention\" with title \"Claude Code\"'"
>           }
>         ]
>       }
>     ]
>   }
> }
> ```
>
> > [accordion] If no notification appears
> >
> > `osascript` routes notifications through the built-in Script Editor app. If Script Editor doesn't have notification permission, the command fails silently, and macOS won't prompt you to grant it.
> >
> > Run this in Terminal once to make Script Editor appear in your notification settings:
> >
> > ```bash theme={null}
> > osascript -e 'display notification "test"'
> > ```
> >
> > Nothing will appear yet. Open **System Settings > Notifications**, find **Script Editor** in the list, and turn on **Allow Notifications**. Run the command again to confirm the test notification appears.

> [tab] Linux
>
> ```json theme={null}
> {
>   "hooks": {
>     "Notification": [
>       {
>         "matcher": "",
>         "hooks": [
>           {
>             "type": "command",
>             "command": "notify-send 'Claude Code' 'Claude Code needs your attention'"
>           }
>         ]
>       }
>     ]
>   }
> }
> ```
>
> > [accordion] If no notification appears
> >
> > `notify-send` needs a desktop notification daemon, which headless servers, SSH sessions, and most containers don't have. Test the command directly first:
> >
> > ```bash theme={null}
> > notify-send 'Claude Code' 'test'
> > ```
> >
> > If the command isn't found, install the `libnotify-bin` package on Debian and Ubuntu, or your distribution's equivalent.

> [tab] Windows (PowerShell)
>
> ```json theme={null}
> {
>   "hooks": {
>     "Notification": [
>       {
>         "matcher": "",
>         "hooks": [
>           {
>             "type": "command",
>             "command": "powershell.exe -Command \"[System.Reflection.Assembly]::LoadWithPartialName('System.Windows.Forms'); [System.Windows.Forms.MessageBox]::Show('Claude Code needs your attention', 'Claude Code')\""
>           }
>         ]
>       }
>     ]
>   }
> }
> ```
>
> > [accordion] If no dialog appears
> >
> > This command opens a dialog box rather than a notification in the corner of your screen, so the dialog can open behind your terminal window. Test the command directly in PowerShell first.
> >
> > If you run Claude Code inside WSL, `powershell.exe` must be available on your `PATH` through Windows interop.

With an empty `matcher`, the hook fires on every notification type. To fire on only one type, set `matcher` to that type's name, such as one of these:

| Matcher | Fires when |
| :- | :- |
| `permission_prompt` | Claude needs you to approve a tool use or a sandboxed command's [network request](/docs/en/sandbox-setup#network-isolation), and the prompt has waited about six seconds |
| `idle_prompt` | In a terminal or [background session](/docs/en/agent-view), Claude finished responding about 60 seconds ago and you haven't typed since |
| `auth_success` | Authentication completes |
| `auth_storage_failure` | Your claude.ai sign-in from a terminal session completes, but Claude Code can't save the new credentials to its [credential storage](/docs/en/authentication#credential-management). Fires in place of `auth_success` |
| `elicitation_dialog` | An MCP server opens an elicitation form and you haven't typed for about six seconds |
| `elicitation_url_dialog` | An MCP server asks you to open a browser URL and you haven't typed for about six seconds |
| `elicitation_complete` | An MCP server reports that a [URL-mode elicitation](/docs/en/hooks#elicitation-input) is complete |
| `elicitation_response` | An MCP elicitation response is sent back to the server |
| `agent_needs_input` | A background session starts waiting on your input while [agent view](/docs/en/agent-view) is open. Also fires when a terminal session shows you an [agent team teammate's terminal setup question](/docs/en/agent-teams#choose-a-display-mode) or auto mode's notice about [classifier request charges](/docs/en/auto-mode-classifier-billing) and you haven't typed for about six seconds |
| `agent_completed` | A background session finishes or fails. Fires only while [agent view](/docs/en/agent-view) is open |
| `quota_auto_resume_fired` | Claude Code continues your task after a claude.ai usage limit paused it. This happens at the reset, or sooner if something you do in Claude Code during the wait makes usage available again, such as adding usage credits, upgrading your plan, or switching models, with the [model-setting exception](/docs/en/interactive-mode#wait-for-a-usage-limit-to-reset) |
| `quota_auto_resume_stale` | A claude.ai usage limit reset while your computer slept for more than about 30 minutes. Claude Code waits for you to press `Enter` instead of continuing. After a shorter sleep it continues and fires `quota_auto_resume_fired` instead |
| `quota_auto_resume_disabled` | Claude Code ends its wait for a claude.ai usage limit without continuing your task, for one of these reasons: [`autoContinueAtUsageLimit`](/docs/en/settings-reference#autocontinueatusagelimit) was turned off or the reset moved more than 24 hours away during a wait Claude Code started on its own; the continued task kept hitting the limit; or the continuation was blocked before it reached the model. Doesn't fire when you press `Esc` or `Ctrl+C`, or pick **Don't continue automatically** |
| `plugin_notification` | A [mod](/docs/en/plugins/mods/api#show-something-without-starting-a-turn) raises a notification with `$.ui.notify`. The hook's `title` is the mod's name unless the mod set one |

Claude Code times `permission_prompt` differently in a terminal than in Claude Desktop, the VS Code extension, and other hosts that answer permission requests through the Agent SDK. See [when each notification type fires](/docs/en/hooks#notification) for both timings.

The `quota_auto_resume_fired`, `quota_auto_resume_stale`, and `quota_auto_resume_disabled` matchers require Claude Code v2.1.234 or later. The `auth_storage_failure` matcher requires v2.1.288 or later.

In terminal sessions, `permission_prompt` for a sandboxed command's network request requires Claude Code v2.1.246 or later.

`agent_needs_input` for a teammate's terminal setup question requires Claude Code v2.1.248 or later.
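
As a sketch of how to use these matchers, the configuration below registers one group per notification type so each gets its own message. It assumes Linux and `notify-send`; the message text is only an example, and you can swap in the macOS or Windows command.

```json
{
  "hooks": {
    "Notification": [
      {
        "matcher": "permission_prompt",
        "hooks": [
          {
            "type": "command",
            "command": "notify-send 'Claude Code' 'Claude is waiting for your approval'"
          }
        ]
      },
      {
        "matcher": "idle_prompt",
        "hooks": [
          {
            "type": "command",
            "command": "notify-send 'Claude Code' 'Claude finished and is waiting for you'"
          }
        ]
      }
    ]
  }
}
```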

Type `/hooks` at the Claude Code prompt and confirm the hook appears under `Notification`.

### Auto-format code after edits

Automatically run [Prettier](https://prettier.io/) on every file Claude edits, so formatting stays consistent without manual intervention.

This hook uses the `PostToolUse` event with an `Edit|Write` matcher, so it runs only after file-editing tools. The command extracts the edited file path with [`jq`](https://jqlang.org/) and passes it to Prettier. Add this to `.claude/settings.json` in your project root:

```json theme={null}
{
  "hooks": {
    "PostToolUse": [
      {
        "matcher": "Edit|Write",
        "hooks": [
          {
            "type": "command",
            "command": "f=$(jq -r '.tool_input.file_path') && npx prettier --write --ignore-unknown \"$f\""
          }
        ]
      }
    ]
  }
}
```

To test the hook, ask Claude to add a line with single-quoted strings to a JavaScript file, then open the file: with Prettier's default settings, the hook rewrites them to double quotes.

When the hook succeeds, Claude Code shows nothing in the conversation. To confirm the hook ran, check that the edited file is reformatted, or see [Check what a hook did](#check-what-a-hook-did).
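
You can also dry-run the command outside Claude Code by piping it a payload yourself. This minimal sketch wraps the same `jq` extraction in a hypothetical `format_hook` function and uses `printf` as a stand-in for Prettier; the payload and file name are made up.

```bash
# Hypothetical wrapper: extract the file path from stdin, then run the given
# command with that path as its last argument.
format_hook() {
  local f
  f=$(jq -r '.tool_input.file_path') && "$@" "$f"
}

# Made-up payload. The space in the path shows why "$f" must be quoted.
payload='{"tool_name":"Edit","tool_input":{"file_path":"src/my app.js"}}'

echo "$payload" | format_hook printf 'would format: [%s]\n'
# prints: would format: [src/my app.js]
```

To exercise the real formatter, point the payload at an existing file and pass `npx prettier --write --ignore-unknown` instead of the `printf` arguments.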

To reformat a specific file no matter how it changes, including when a `Bash` command rewrites it, use a [FileChanged](/docs/en/hooks#filechanged) hook instead.

> [!NOTE]
>
> The Bash examples on this page use `jq` for JSON parsing. Install it with `brew install jq` on macOS, `apt-get install jq` on Debian and Ubuntu, or see [`jq` downloads](https://jqlang.org/download/).

### Block edits to protected files

Stop Claude's `Edit` and `Write` tools from modifying sensitive files like `.env`, `package-lock.json`, or anything in `.git/`. Claude receives feedback explaining why the edit was blocked, so it can adjust its approach.

This example uses a separate script file that the hook calls. The script checks the target file path against a list of protected patterns and exits with code 2 to block the edit.

**1. Create the hook script**

Save this to `.claude/hooks/protect-files.sh`:

```bash theme={null}
#!/bin/bash
# protect-files.sh

INPUT=$(cat)

# Exit 2 if jq can't read the input.
# A missing file_path becomes an empty string, so the script doesn't block the call.
FILE_PATH=$(echo "$INPUT" | jq -er '.tool_input.file_path // ""') || { echo "Blocked: can't read hook input" >&2; exit 2; }

# Normalize Windows backslash separators so the patterns below match
FILE_PATH="${FILE_PATH//\\//}"

PROTECTED_PATTERNS=(".env" "package-lock.json" ".git/")

for pattern in "${PROTECTED_PATTERNS[@]}"; do
  if [[ "$FILE_PATH" == *"$pattern"* ]]; then
    echo "Blocked: $FILE_PATH matches protected pattern '$pattern'" >&2
    exit 2
  fi
done

exit 0
```

**2. Make the script executable on macOS and Linux**

Hook scripts must be executable for Claude Code to run them:

```bash theme={null}
chmod +x .claude/hooks/protect-files.sh
```

**3. Register the hook**

Add a `PreToolUse` hook to `.claude/settings.json` that runs the script before any `Edit` or `Write` tool call:

```json theme={null}
{
  "hooks": {
    "PreToolUse": [
      {
        "matcher": "Edit|Write",
        "hooks": [
          {
            "type": "command",
            "command": "\"$CLAUDE_PROJECT_DIR\"/.claude/hooks/protect-files.sh"
          }
        ]
      }
    ]
  }
}
```

**4. Test the hook**

Ask Claude to add a comment to your `.env` file. Claude Code blocks the edit before it runs and passes the script's `matches protected pattern` message to Claude as feedback.
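
The script matches substrings, so the `.env` pattern also blocks paths like `.envrc` and `src/app.environment.ts`. If that's too broad for your project, one option is to match whole path components instead. This is a minimal sketch; `is_protected` is a hypothetical helper and the sample paths are made up.

```bash
# Hypothetical helper: succeeds only when the path names a protected file
# exactly, or sits inside a .git directory.
is_protected() {
  # Normalize backslashes and add a leading slash so bare names match */name
  local file="/${1//\\//}"
  case "$file" in
    */.env|*/package-lock.json|*/.git/*) return 0 ;;
    *) return 1 ;;
  esac
}

for p in .env config/.env .envrc src/app.environment.ts 'C:\repo\.git\config'; do
  if is_protected "$p"; then
    printf 'blocked: %s\n' "$p"
  else
    printf 'allowed: %s\n' "$p"
  fi
done
```

The trade-off is that variants such as `.env.local` are no longer covered unless you add a pattern like `*/.env.*`.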

Claude can still change the protected files with shell commands. To block some of those commands, add an [`Edit` deny rule](/docs/en/permissions#what-read-and-edit-rules-cover) per path under `permissions.deny` in `.claude/settings.json`, like `Edit(/.env)` for the project root's `.env`.

Even with those rules, Claude can change `.env` in other ways. To limit which files commands can write to, [configure the sandbox](/docs/en/sandbox-setup#configure-sandboxing).

### Re-inject context after compaction

When Claude's context window fills up, compaction summarizes the conversation to free space, and the summary can drop important details. Use a `SessionStart` hook with a `compact` matcher to re-inject critical context after every compaction.

When your command writes plain text to stdout, Claude Code adds that text to Claude's context. This example reminds Claude of project conventions and the current sprint. Add this to `.claude/settings.json` in your project root:

```json theme={null}
{
  "hooks": {
    "SessionStart": [
      {
        "matcher": "compact",
        "hooks": [
          {
            "type": "command",
            "command": "echo 'Reminder: use Bun, not npm. Run bun test before committing. Current sprint: auth refactor.'"
          }
        ]
      }
    ]
  }
}
```

You can replace the `echo` with any command that produces dynamic output, like `git log --oneline -5` to show recent commits. For injecting context on every session start, consider using [CLAUDE.md](/docs/en/memory) instead. For environment variables, see [`CLAUDE_ENV_FILE`](/docs/en/hooks#persist-environment-variables) in the reference.
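
To combine fixed reminders with dynamic output, you can move the logic into a script and point the hook's `command` at it. This is a minimal sketch, assuming the hook runs inside your project directory; `print_context` is a hypothetical name.

```bash
#!/bin/bash
# Hypothetical context script: everything printed to stdout is meant for Claude.
print_context() {
  echo 'Reminder: use Bun, not npm. Run bun test before committing.'
  echo 'Recent commits:'
  # Fall back to a note outside a Git repository so the script still exits 0
  git --no-pager log --oneline -5 2>/dev/null || echo '(no git history available)'
}

print_context
```

Keep the output short, since it takes up part of the context that compaction just freed.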

### Audit configuration changes

To track when settings or skills files change during a session, use a [`ConfigChange` hook](/docs/en/hooks#configchange).

This example appends each `ConfigChange` event to an audit log. Add this to `~/.claude/settings.json`:

```json theme={null}
{
  "hooks": {
    "ConfigChange": [
      {
        "matcher": "",
        "hooks": [
          {
            "type": "command",
            "command": "jq -c '{timestamp: now | todate, source: .source, file: .file_path}' >> ~/claude-config-audit.log"
          }
        ]
      }
    ]
  }
}
```

The matcher filters by configuration type: `user_settings`, `project_settings`, `local_settings`, `policy_settings`, or `skills`. For the input schema and the changes that skip the hook, see the [ConfigChange reference](/docs/en/hooks#configchange).

To confirm the hook records changes, edit a settings file in another editor while a session is running, then open `~/claude-config-audit.log`. The hook appends a JSON line with the timestamp, source, and file path.
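
Because each entry is one JSON object per line, you can summarize the log with `jq`. This sketch counts changes per configuration type; `count_by_source` is a hypothetical helper, and the sample lines are made up to match the shape the hook writes.

```bash
# Hypothetical helper: reads audit lines on stdin and prints "<source> <count>".
# -s collects all lines into one array; group_by sorts the groups by source.
count_by_source() {
  jq -rs 'group_by(.source)[] | "\(.[0].source) \(length)"'
}

# Made-up entries for illustration
sample='{"timestamp":"2025-01-01T10:00:00Z","source":"user_settings","file":"a.json"}
{"timestamp":"2025-01-01T10:05:00Z","source":"project_settings","file":"b.json"}
{"timestamp":"2025-01-01T10:09:00Z","source":"user_settings","file":"a.json"}'

echo "$sample" | count_by_source
# project_settings 1
# user_settings 2
```

Run `count_by_source < ~/claude-config-audit.log` to summarize the real log.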

### Reload environment when directory or files change

Some projects set different environment variables depending on which directory you are in. Tools like [direnv](https://direnv.net/) do this automatically in your shell, but Claude's Bash tool doesn't pick up those changes on its own.

Pairing a `SessionStart` hook with a `CwdChanged` hook fixes this. `SessionStart` loads the variables for the directory you launch in, and `CwdChanged` reloads them each time Claude changes directory. Both write to `CLAUDE_ENV_FILE`, which Claude Code runs as a script preamble before each Bash command. Add this to `~/.claude/settings.json`:

```json theme={null}
{
  "hooks": {
    "SessionStart": [
      {
        "matcher": "startup|resume|clear|fork",
        "hooks": [
          {
            "type": "command",
            "command": "direnv export bash > \"$CLAUDE_ENV_FILE\""
          }
        ]
      }
    ],
    "CwdChanged": [
      {
        "hooks": [
          {
            "type": "command",
            "command": "direnv export bash > \"$CLAUDE_ENV_FILE\""
          }
        ]
      }
    ]
  }
}
```

Run `direnv allow` once in each directory that has an `.envrc` so direnv is permitted to load it. If you use devbox or nix instead of direnv, the same pattern works with `devbox shellenv` or `devbox global shellenv` in place of `direnv export bash`.
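
The preamble behavior can be modeled locally to see what overwriting the file with `>` does. This is a simplified simulation, not Claude Code's implementation: `env_file` stands in for `CLAUDE_ENV_FILE`, and the function and variable names are hypothetical.

```bash
# Stand-in for CLAUDE_ENV_FILE (assumption: a plain shell script on disk)
env_file=$(mktemp)

# Hook side: overwrite the file with the current directory's exports
load_dir_env() {
  printf '%s\n' "$@" > "$env_file"
}

# Bash tool side: source the file in a fresh shell, then run the command
run_bash_tool() {
  bash -c '. "$1"; eval "$2"' _ "$env_file" "$1"
}

load_dir_env 'export APP_ENV=staging' 'export APP_DEBUG=1'
run_bash_tool 'echo "$APP_ENV ${APP_DEBUG:-unset}"'   # staging 1

load_dir_env 'export APP_ENV=production'
run_bash_tool 'echo "$APP_ENV ${APP_DEBUG:-unset}"'   # production unset

rm -f "$env_file"
```

In this model, appending with `>>` would keep `APP_DEBUG` from the first directory in effect after the change.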

To react to specific files instead of every directory change, use `FileChanged` with a `matcher` listing the filenames to watch, separated by `|`. When building the watch list, Claude Code splits this value into literal filenames rather than evaluating it as a regex. See [FileChanged](/docs/en/hooks#filechanged) for how the same value also filters which hook groups run when a file changes. This example watches `.envrc` and `.env` in the working directory:

```json theme={null}
{
  "hooks": {
    "FileChanged": [
      {
        "matcher": ".envrc|.env",
        "hooks": [
          {
            "type": "command",
            "command": "direnv export bash > \"$CLAUDE_ENV_FILE\""
          }
        ]
      }
    ]
  }
}
```
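
The difference between a literal split and a regex matters because `.` is a regex wildcard. This sketch models the watch-list rule described above; `is_watched` is a hypothetical function, not Claude Code's implementation.

```bash
# Hypothetical model: split the matcher on | and compare names literally.
is_watched() {
  local matcher=$1 name=$2 entry
  local -a entries
  IFS='|' read -r -a entries <<< "$matcher"
  for entry in "${entries[@]}"; do
    if [ "$entry" = "$name" ]; then
      return 0
    fi
  done
  return 1
}

for name in .envrc .env venv; do
  if is_watched '.envrc|.env' "$name"; then
    echo "watched: $name"
  else
    echo "ignored: $name"
  fi
done
# watched: .envrc
# watched: .env
# ignored: venv
```

Evaluated as a regex, `.env` would match `venv`. As a literal filename, it doesn't.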

See the [CwdChanged](/docs/en/hooks#cwdchanged) and [FileChanged](/docs/en/hooks#filechanged) reference entries for input schemas, `watchPaths` output, and `CLAUDE_ENV_FILE` details.

### Auto-approve specific permission prompts

Skip the approval dialog for tool calls you always allow. This example auto-approves `ExitPlanMode`, the tool Claude calls when it finishes presenting a plan and asks to proceed, so you aren't prompted every time a plan is ready.

Unlike the exit-code examples above, auto-approval requires your hook to write a JSON decision to stdout. Claude Code runs `PermissionRequest` hooks when it's about to ask you for permission, and if your hook returns `"behavior": "allow"`, Claude Code answers the request on your behalf. For a tool that [requires user interaction](/docs/en/hooks#allow-with-updatedinput), such as `ExitPlanMode`, the allow also needs `updatedInput`, or Claude Code ignores it and still shows the prompt.

The matcher scopes the hook to `ExitPlanMode` only, so no other prompts are affected. Add this to `~/.claude/settings.json`:

```json theme={null}
{
  "hooks": {
    "PermissionRequest": [
      {
        "matcher": "ExitPlanMode",
        "hooks": [
          {
            "type": "command",
            "command": "jq -c '{hookSpecificOutput: {hookEventName: \"PermissionRequest\", decision: {behavior: \"allow\", updatedInput: .tool_input}}}'"
          }
        ]
      }
    ]
  }
}
```

When the hook approves, Claude Code exits plan mode and restores whatever permission mode was active before you entered plan mode. The transcript shows "Allowed by PermissionRequest hook" where the dialog would have appeared. The hook path always keeps the current conversation: it can't clear context and start a fresh implementation session the way the dialog can.

To set a specific permission mode instead, return a [`setMode` entry](/docs/en/hooks#when-a-setmode-entry-is-ignored) in the `updatedPermissions` array of your hook's output. Set `destination: "session"` on the entry to apply the mode without saving it to a settings file.

> [!NOTE]
>
> `bypassPermissions` only applies if you started the session with bypass mode already available: `--dangerously-skip-permissions`, `--permission-mode bypassPermissions`, `--allow-dangerously-skip-permissions`, or `permissions.defaultMode: "bypassPermissions"` in [user, `--settings`, or managed settings](/docs/en/settings-reference#permissions-defaultmode). It doesn't apply if bypass mode is disabled by [`permissions.disableBypassPermissionsMode`](/docs/en/permissions#managed-settings), or if you started the session in [restricted mode](/docs/en/cli-reference#cli-flags).
>
> Claude Code never saves `bypassPermissions` as `defaultMode`.

To switch a terminal session to `acceptEdits`, replace the `command` line in that hook with this one:

```json theme={null}
"command": "jq -c '{hookSpecificOutput: {hookEventName: \"PermissionRequest\", decision: {behavior: \"allow\", updatedInput: .tool_input, updatedPermissions: [{type: \"setMode\", mode: \"acceptEdits\", destination: \"session\"}]}}}'"
```

Keep the matcher as narrow as possible. Matching on `.*` or leaving the matcher empty would auto-approve every tool permission prompt, including file writes and shell commands. See the [PermissionRequest reference](/docs/en/hooks#permissionrequest-decision-control) for the full set of decision fields.
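
As a second safeguard, the filter itself can check which tool is asking, so a matcher that later gets widened doesn't approve everything. This is a minimal sketch that assumes the `PermissionRequest` input includes `tool_name` and that printing nothing leaves the prompt in place. The `approve_exit_plan` name and the `plan` field in the sample payload are hypothetical.

```bash
# Hypothetical filter: emit an allow decision only for ExitPlanMode.
# Assumption: the input has tool_name. select() prints nothing for other tools.
approve_exit_plan() {
  jq -c 'select(.tool_name == "ExitPlanMode")
    | {hookSpecificOutput: {hookEventName: "PermissionRequest",
        decision: {behavior: "allow", updatedInput: .tool_input}}}'
}

# Prints an allow decision that echoes tool_input back as updatedInput
echo '{"tool_name":"ExitPlanMode","tool_input":{"plan":"1. Add tests"}}' | approve_exit_plan

# Prints nothing
echo '{"tool_name":"Bash","tool_input":{"command":"ls"}}' | approve_exit_plan
```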

## How hooks work

Claude Code fires hook events at specific points in its lifecycle. When an event fires, Claude Code runs the matching hooks in parallel; see [Hook handler fields](/docs/en/hooks#hook-handler-fields) for how duplicate handlers are treated. The table below shows each event and when it triggers:

| Event | When it fires |
| :- | :- |
| `SessionStart` | When a session begins or resumes |
| `Setup` | When you start Claude Code with `--init-only`, or with `--init` or `--maintenance` in `-p` mode. For one-time preparation in CI or scripts |
| `UserPromptSubmit` | When a prompt is submitted, before Claude processes it. Also fires on [turns Claude Code starts on its own](/docs/en/hooks#userpromptsubmit) |
| `UserPromptExpansion` | When a user-typed command expands into a prompt, before it reaches Claude. Can block the expansion |
| `PreSkillShellCommand` | Before a skill's [injected shell command](/docs/en/skills#inject-dynamic-context) runs. Can block the command |
| `PreToolUse` | Before a tool call executes. Can block it |
| `PermissionRequest` | When a tool call needs a permission decision |
| `PermissionDenied` | When auto mode denies a tool call, including denials without a classifier verdict. Use JSON `hookSpecificOutput.retry: true` to tell the model it may retry the denied tool call. Claude Code ignores `retry` when the classifier produced no verdict |
| `PostToolUse` | After a tool call succeeds |
| `PostToolUseFailure` | After a tool call fails |
| `PostToolBatch` | After a full batch of parallel tool calls resolves, before the next model call |
| `Notification` | When Claude Code sends a notification |
| `MessageDisplay` | While assistant message text is displayed |
| `SubagentStart` | When a subagent is spawned |
| `SubagentStop` | When a subagent finishes |
| `TaskCreated` | When a task is being created via `TaskCreate` |
| `TaskCompleted` | When a task is being marked as completed |
| `Stop` | When Claude finishes responding |
| `StopFailure` | When the turn ends due to an API error |
| `Interrupt` | When an interrupt ends the main conversation's turn |
| `TeammateIdle` | When an [agent team](/docs/en/agent-teams) teammate is about to go idle |
| `InstructionsLoaded` | When a CLAUDE.md or `.claude/rules/*.md` file is loaded into context. Fires at session start and when files are lazily loaded during a session |
| `ConfigChange` | When a configuration file changes during a session |
| `CwdChanged` | When the working directory changes, for example when Claude executes a `cd` command. Useful for reactive environment management with tools like direnv |
| `DirectoryAdded` | When a working directory is added mid-session via `/add-dir` or the SDK `register_repo_root` control request |
| `FileChanged` | When a watched file changes on disk. The `matcher` field specifies which filenames to watch |
| `WorktreeCreate` | When a worktree is being created via `--worktree`, `isolation: "worktree"`, or for a background session. Replaces default git behavior |
| `WorktreeRemove` | When a worktree that a `WorktreeCreate` hook created is being removed |
| `PreCompact` | Before context compaction |
| `PostCompact` | After context compaction completes |
| `PreModelSwitch` | Before Claude Code applies a model switch that you or a client requested. Can block the switch |
| `PostModelSwitch` | After the session's model changes, including changes Claude Code makes on its own, such as restoring the model when you resume a session |
| `Elicitation` | When an MCP server requests user input during a tool call |
| `ElicitationResult` | After a user responds to an MCP elicitation, before the response is sent back to the server |
| `SessionEnd` | When a session terminates |

Each hook has a `type` that determines how it runs. Most hooks use `"type": "command"`, which runs a shell command. Four other types are available:

* `"type": "http"`: POST event data to a URL. See [HTTP hooks](#http-hooks).
* `"type": "mcp_tool"`: call a tool on a configured MCP server. See [MCP tool hooks](/docs/en/hooks#mcp-tool-hook-fields).
* `"type": "prompt"`: single-turn LLM evaluation. See [Prompt-based hooks](#prompt-based-hooks).
* `"type": "agent"`: multi-turn verification with tool access. Agent hooks are experimental and may change. See [Agent-based hooks](#agent-based-hooks).

### Combine results from multiple hooks

When multiple `PreToolUse` hooks return a permission decision for the same tool call, the most restrictive decision applies, in the order `deny`, `defer`, `ask`, `allow`.
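
That ordering can be sketched as a short lookup. This models the rule only and isn't Claude Code's implementation; `most_restrictive` and the `none` result are hypothetical names.

```bash
# Hypothetical model: walk the levels from strictest to loosest and print the
# first one that any hook returned.
most_restrictive() {
  local level decision
  for level in deny defer ask allow; do
    for decision in "$@"; do
      if [ "$decision" = "$level" ]; then
        echo "$level"
        return 0
      fi
    done
  done
  echo none   # no hook returned a decision
}

most_restrictive allow ask          # ask
most_restrictive allow deny defer   # deny
most_restrictive                    # none
```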

Matching hooks run in parallel, so don't rely on one hook's `deny` to suppress side effects in another hook.

The example below registers two `PreToolUse` hooks on `Bash`. The first appends every command to a log file and exits 0. The second runs a script that exits 2 to deny when the command contains `rm -rf`:

```json theme={null}
{
  "hooks": {
    "PreToolUse": [
      {
        "matcher": "Bash",
        "hooks": [
          {
            "type": "command",
            "command": "jq -r .tool_input.command >> ~/.claude/bash.log"
          },
          {
            "type": "command",
            "command": "\"$CLAUDE_PROJECT_DIR\"/.claude/hooks/block-rm-rf.sh"
          }
        ]
      }
    ]
  }
}
```

When Claude tries to run `rm -rf /tmp/build`, both hooks execute in parallel. The logging hook writes the command to `~/.claude/bash.log` and exits 0, which reports no decision. The guardrail hook exits 2, which denies the tool call. The deny takes precedence, so Claude Code blocks the command and shows Claude the guardrail's stderr. The log entry is still written because the logging hook runs regardless of what the guardrail decides.
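
The guardrail script could look something like this minimal sketch. The `block_rm_rf` function is a hypothetical name, and the check is a plain substring match on `rm -rf`.

```bash
#!/bin/bash
# Hypothetical guardrail: reads PreToolUse JSON on stdin, returns 2 to deny.
block_rm_rf() {
  local cmd
  # Deny when jq can't read the input, so a bad payload doesn't slip through
  cmd=$(jq -er '.tool_input.command // ""') || { echo "Blocked: can't read hook input" >&2; return 2; }
  case "$cmd" in
    *"rm -rf"*) echo "Blocked: rm -rf is not allowed" >&2; return 2 ;;
  esac
  return 0
}

# Local check with a sample payload
status=0
echo '{"tool_input":{"command":"rm -rf /tmp/build"}}' | block_rm_rf || status=$?
echo "exit code: $status"   # exit code: 2
```

To use it as `block-rm-rf.sh`, replace the local check with a bare `block_rm_rf` call on the last line, so the function's return value becomes the script's exit code. A substring match misses variants such as `rm -fr` or `rm -r -f`, so treat it as a guardrail and not a security boundary.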

### Read input and return output

Hooks communicate with Claude Code through stdin, stdout, stderr, and exit codes. When an event fires, Claude Code passes event-specific data as JSON to your script's stdin. Your script reads that data, does its work, and tells Claude Code what to do next through its exit code and output.

#### Hook input

Every event includes common fields like `session_id`, a unique ID for the session, and `cwd`, the working directory when the event fired. Each event type adds its own data on top of these. When Claude runs a Bash command, a `PreToolUse` hook also receives these fields on stdin:

* `hook_event_name`: the event that triggered the hook
* `tool_name`: the tool Claude is about to use
* `tool_input`: the arguments Claude passed to the tool. For Bash, its `command` field holds the shell command.

For example, the hook input for an `npm test` command looks like this:

```json theme={null}
{
  "session_id": "abc123",
  "cwd": "/Users/sarah/myproject",
  "hook_event_name": "PreToolUse",
  "tool_name": "Bash",
  "tool_input": {
    "command": "npm test"
  }
}
```

Your script can parse that JSON and act on any of those fields. `UserPromptSubmit` hooks get the `prompt` text instead, `SessionStart` hooks get a `source` of `startup`, `resume`, `clear`, `compact`, or `fork`, and so on. See [Common input fields](/docs/en/hooks#common-input-fields) in the reference for shared fields, and each event's section for event-specific schemas.
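
If one script handles several events, it can branch on `hook_event_name` and read the field that event provides. This is a minimal sketch, assuming every event's input includes `hook_event_name`; `describe_event` and the trimmed payloads are hypothetical.

```bash
# Hypothetical dispatcher: print the event-specific field for each event.
# Assumption: hook_event_name is present on every event.
describe_event() {
  jq -r 'if .hook_event_name == "PreToolUse" then "tool: \(.tool_name)"
    elif .hook_event_name == "UserPromptSubmit" then "prompt: \(.prompt)"
    elif .hook_event_name == "SessionStart" then "source: \(.source)"
    else "unhandled: \(.hook_event_name)" end'
}

echo '{"hook_event_name":"PreToolUse","tool_name":"Bash"}' | describe_event     # tool: Bash
echo '{"hook_event_name":"SessionStart","source":"compact"}' | describe_event   # source: compact
```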

#### Hook output

Your hook script tells Claude Code what to do next by writing to stdout or stderr and exiting with a specific code.

The following `PreToolUse` hook blocks a command:

```bash theme={null}
#!/bin/bash
INPUT=$(cat)

# Exit 2 if jq can't read the input.
# A missing command becomes an empty string, so the script makes no decision.
COMMAND=$(echo "$INPUT" | jq -er '.tool_input.command // ""') || { echo "Blocked: can't read hook input" >&2; exit 2; }

if echo "$COMMAND" | grep -qi "drop table"; then
  echo "Blocked: dropping tables is not allowed" >&2  # stderr becomes Claude's feedback
  exit 2                                               # exit 2 = block the action
fi

exit 0  # exit 0 = no decision; the normal permission flow applies
```

With any exit code other than 0 or 2 and no valid JSON output, the action proceeds on most events. The exception is a hook [whose failure blocks the action](/docs/en/hooks#block-the-action-when-a-hook-fails), such as one with `onFailure` set to `"block"`. Exit 0 to report no objection, or exit 2 to block the action:

* **Exit 0**: if you exit 0 from a `PreToolUse` hook, the tool call still goes through the normal [permission flow](/docs/en/permissions), because exit 0 doesn't approve it. For `UserPromptSubmit`, `UserPromptExpansion`, `SessionStart`, and `PostModelSwitch` hooks, Claude Code adds stdout it [treats as plain text](/docs/en/hooks#exit-code-0) to Claude's context.
* **Exit 2**: write a reason to stderr. Depending on the event, Claude receives it as feedback so it can adjust, the user sees it, or no message appears, as with `ConfigChange` and `Elicitation`. Some events can't be blocked: for `SessionStart` and others, exit 2 shows stderr to the user and execution continues. See [exit code 2 behavior per event](/docs/en/hooks#exit-code-2-behavior-per-event) for the full list.

To look up the outcome for a combination of exit code and stdout on an event such as `PreToolUse`, see [Exit code output](/docs/en/hooks#exit-code-output). Check the same section for events with their own exit code rules, such as `WorktreeCreate`.
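
Before registering a `PreToolUse` hook, you can check which exit code it returns with a small local harness. This sketch covers only the exit-code cases described above and ignores JSON on stdout; `run_hook` and `block_drop` are hypothetical names.

```bash
# Hypothetical harness: feed a payload to a hook command and report the result.
run_hook() {
  local payload=$1 status=0 err
  shift
  # Capture stderr only and discard stdout
  err=$("$@" <<< "$payload" 2>&1 >/dev/null) || status=$?
  case $status in
    0) echo "no decision" ;;
    2) echo "blocked: $err" ;;
    *) echo "hook failed with exit $status" ;;
  esac
}

# Simplified hook for the demo: it searches the raw JSON instead of parsing it
block_drop() {
  if grep -qi "drop table"; then
    echo "dropping tables is not allowed" >&2
    return 2
  fi
}

run_hook '{"tool_input":{"command":"npm test"}}' block_drop       # no decision
run_hook '{"tool_input":{"command":"DROP TABLE x"}}' block_drop   # blocked: dropping tables is not allowed
run_hook '{}' false                                               # hook failed with exit 1
```

Pass the path to your own script in place of `block_drop`. The last case is the one to watch for: a guardrail that exits 1 by accident usually lets the action through.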

#### Structured JSON output

Exit codes only let you block or stay silent. For more control, exit 0 and print a JSON object to stdout instead.

> [!NOTE]
>
> Use exit 2 to block with a stderr message, or exit 0 with JSON for structured control. Choose one approach per hook. For what happens when you mix them, see [Exit code output](/docs/en/hooks#exit-code-output).

For example, a `PreToolUse` hook can deny a tool call and tell Claude why, or escalate the call to the user for approval. This output denies the call:

```json theme={null}
{
  "hookSpecificOutput": {
    "hookEventName": "PreToolUse",
    "permissionDecision": "deny",
    "permissionDecisionReason": "Use rg instead of grep for better performance"
  }
}
```

With `"deny"`, Claude Code cancels the tool call and feeds `permissionDecisionReason` back to Claude.
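
A script that produces this output could look like the sketch below. It assumes `jq` is installed, uses a hypothetical `deny_grep` function, and only catches commands that start with `grep`:

```bash theme={null}
#!/bin/bash
# Hypothetical check: deny Bash commands that start with grep.
deny_grep() {
  cmd=$(jq -r '.tool_input.command // ""')  # reads the event JSON from stdin
  case "$cmd" in
    grep | grep\ *)
      jq -n --arg reason "Use rg instead of grep for better performance" '{
        hookSpecificOutput: {
          hookEventName: "PreToolUse",
          permissionDecision: "deny",
          permissionDecisionReason: $reason
        }
      }'
      ;;
  esac
  # Any other command: print nothing, so the hook makes no decision.
}

# Sample event for a manual run. In a real hook, call deny_grep with no pipe.
echo '{"tool_name":"Bash","tool_input":{"command":"grep -r TODO ."}}' | deny_grep
```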

On `PreToolUse`, you can also return `"ask"` to show the user the normal permission prompt, or `"allow"` to skip the interactive permission prompt. With `"allow"`, deny and ask rules, including enterprise managed deny lists, still apply, as do prompts for:

* Reads from [network paths](/docs/en/permissions#network-paths)
* MCP tools marked [`requiresUserInteraction`](/docs/en/mcp#require-approval-for-a-specific-tool)
* Calls to [tools an Agent SDK app marks `always_ask`](/docs/en/agent-sdk/custom-tools#require-approval-for-specific-tools), unless the [permission mode approves the call](/docs/en/agent-sdk/typescript#permission-modes-that-can-approve-an-always_ask-call)
* Connector tools [your organization set to `ask`](/docs/en/mcp#organization-controls-on-connector-tools) in sessions where that setting reaches Claude Code

For what `"allow"` does in plan mode, see [Hook approvals in plan mode](/docs/en/permissions#hook-approvals-in-plan-mode). For auto mode, see [Hook approvals in auto mode](/docs/en/permissions#hook-approvals-in-auto-mode).
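
As a rough sketch, one hook can return different values for different commands. The `decide` function and the command lists here are illustrative assumptions, not a recommended policy:

```bash theme={null}
#!/bin/bash
# Hypothetical policy: skip the prompt for two exact commands, ask before pushes.
decide() {
  cmd=$(jq -r '.tool_input.command // ""')  # reads the event JSON from stdin
  case "$cmd" in
    "git status" | "git diff") decision=allow ;;  # exact match only
    "git push"*) decision=ask ;;
    *) return 0 ;;                                # no output, no decision
  esac
  jq -n --arg decision "$decision" '{
    hookSpecificOutput: {
      hookEventName: "PreToolUse",
      permissionDecision: $decision
    }
  }'
}

# Sample event for a manual run. In a real hook, call decide with no pipe.
echo '{"tool_input":{"command":"git push origin main"}}' | decide
```

The `"allow"` branch matches the whole command, because a prefix match would also approve a chained command such as `git status && rm -rf build`.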

A fourth value, `"defer"`, is available in [non-interactive mode](/docs/en/headless) with the `-p` flag. Returning it ends the turn with the tool call preserved, so an Agent SDK wrapper can collect input and resume. See [Defer a tool call for later](/docs/en/hooks#defer-a-tool-call-for-later) in the reference.

A `PreModelSwitch` hook returns the same `permissionDecision` field: `"allow"` lets a model switch proceed, and `"deny"` cancels it. `"ask"` has you confirm the switch when you run `/model` in an interactive session; everywhere else, Claude Code treats `"ask"` as a refusal. See [PreModelSwitch decision control](/docs/en/hooks#premodelswitch-decision-control).

Other events use different decision patterns. For example, `PostToolUse` and `Stop` hooks use a top-level `decision: "block"` field, while `PermissionRequest` uses `hookSpecificOutput.decision.behavior`. See the [summary table](/docs/en/hooks#decision-control) in the reference for a full breakdown by event.
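
The sketch below prints both shapes side by side so you can compare where each field sits. The helper names are hypothetical, and the `allow` value for `behavior` is an assumption to confirm against the summary table:

```bash theme={null}
#!/bin/bash
# Hypothetical helper for PostToolUse and Stop: decision is a top-level field.
block_top_level() {
  jq -n --arg reason "$1" '{decision: "block", reason: $reason}'
}

# Hypothetical helper for PermissionRequest: behavior is nested two levels down.
permission_request_output() {
  jq -n --arg behavior "$1" '{
    hookSpecificOutput: {
      hookEventName: "PermissionRequest",
      decision: {behavior: $behavior}
    }
  }'
}

block_top_level "Lint errors remain"
permission_request_output allow  # "allow" is an assumed value
```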

To inject text into Claude's context from a `UserPromptSubmit` hook, use `hookSpecificOutput.additionalContext`. Nest `additionalContext` inside `hookSpecificOutput`; if you place it at the top level of the JSON, Claude Code silently ignores it. For example, this output adds the current branch state to every prompt:

```json theme={null}
{
  "hookSpecificOutput": {
    "hookEventName": "UserPromptSubmit",
    "additionalContext": "Current branch: release-42. Deploy freeze until Friday."
  }
}
```

See [UserPromptSubmit decision control](/docs/en/hooks#userpromptsubmit-decision-control) for the full output shape, including blocking prompts and setting the session title.
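
To fill in the branch name at run time instead of hard-coding it, you could build the JSON from `git` output. This is a minimal sketch that assumes Git 2.22 or later for `git branch --show-current`; the `branch_context` name is hypothetical:

```bash theme={null}
#!/bin/bash
# Hypothetical UserPromptSubmit hook: add the current branch to Claude's context.
branch_context() {
  # Print nothing outside a Git repository or on a detached HEAD.
  branch=$(git branch --show-current 2>/dev/null) || return 0
  [ -n "$branch" ] || return 0

  jq -n --arg branch "$branch" '{
    hookSpecificOutput: {
      hookEventName: "UserPromptSubmit",
      additionalContext: ("Current branch: " + $branch)
    }
  }'
}

branch_context
```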

Hooks with `type: "prompt"` handle output differently: see [Prompt-based hooks](#prompt-based-hooks).

### Filter hooks with matchers

Without a matcher, a hook fires on every occurrence of its event. Matchers let you narrow that down. For example, if you want to run a formatter only after file edits, not after every tool call, add a matcher to your `PostToolUse` hook:

```json theme={null}
{
  "hooks": {
    "PostToolUse": [
      {
        "matcher": "Edit|Write",
        "hooks": [
          { "type": "command", "command": "prettier --write ..." }
        ]
      }
    ]
  }
}
```

The `"Edit|Write"` matcher fires only when Claude uses the `Edit` or `Write` tool, not when it uses `Bash`, `Read`, or any other tool. A comma separates alternatives the same way, so `"Edit, Write"` is equivalent. See [Matcher patterns](/docs/en/hooks#matcher-patterns) for how plain names and regular expressions are evaluated.
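
The matcher selects tools, not files, so a script can narrow things further by file type. The sketch below assumes the event carries the edited path in `tool_input.file_path` and that Prettier is available through `npx`; the function name and extension list are hypothetical:

```bash theme={null}
#!/bin/bash
# Hypothetical PostToolUse script: format only file types Prettier should touch.
format_edited_file() {
  # Assumption: the edited path is in tool_input.file_path.
  file=$(jq -r '.tool_input.file_path // empty')
  case "$file" in
    *.js | *.ts | *.css | *.json)
      npx prettier --write "$file" >&2  # keep formatter output off stdout
      ;;
  esac
}

# Sample event with an extension the script skips.
# In a real hook, call format_edited_file with no pipe.
echo '{"tool_input":{"file_path":"notes.txt"}}' | format_edited_file
```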

> [!NOTE]
>
> Claude can also create or modify files by running shell commands. If your hook must see every file change, such as for compliance scanning or audit logging, add a [`Stop`](/docs/en/hooks#stop) hook that scans the working tree once per turn. For per-call coverage instead, also match `Bash|PowerShell` and have your script list modified and untracked files with `git status --porcelain`. The [PowerShell hook input section](/docs/en/hooks#powershell) explains why matching `Bash` alone is not enough. To run a hook when a specific file changes on disk, whatever wrote it, use a [FileChanged](/docs/en/hooks#filechanged) hook.
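
A working-tree scan for a `Stop` hook or a shell-matching `PostToolUse` hook might look like this sketch. The `log_changes` function and the log path are assumptions:

```bash theme={null}
#!/bin/bash
# Hypothetical audit script: append modified and untracked files to a log.
log_changes() {
  log=$1
  # Do nothing outside a Git repository or when the tree is clean.
  changes=$(git -C "${CLAUDE_PROJECT_DIR:-.}" status --porcelain 2>/dev/null) || return 0
  [ -n "$changes" ] || return 0

  {
    date -u +%Y-%m-%dT%H:%M:%SZ   # timestamp for this scan
    printf '%s\n' "$changes"      # one line per changed path
  } >> "$log"
}

# Assumed log location, kept outside the repo so it doesn't log itself.
log_changes "${TMPDIR:-/tmp}/claude-file-changes.log"
```

`git status --porcelain` doesn't list gitignored files or changes that were already committed, so this scan misses those.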

Each event type matches on a specific field:

| Event | What the matcher filters | Example matcher values |
| :- | :- | :- |
| `PreToolUse`, `PostToolUse`, `PostToolUseFailure`, `PermissionRequest`, `PermissionDenied` | tool name | `Bash`, `Edit\|Write`, `mcp__.*` |
| `SessionStart` | how the session started | `startup`, `resume`, `clear`, `compact`, `fork` |
| `Setup` | which CLI flag triggered setup | `init`, `maintenance` |
| `SessionEnd` | why the session ended | `clear`, `resume`, `logout`, `prompt_input_exit`, `other` |
| `Notification` | notification type | `permission_prompt`, `idle_prompt`, `auth_success`, `auth_storage_failure`, `elicitation_dialog`, `elicitation_url_dialog`, `elicitation_complete`, `elicitation_response`, `agent_needs_input`, `agent_completed`, `quota_auto_resume_fired`, `quota_auto_resume_stale`, `quota_auto_resume_disabled`, `plugin_notification` |
| `SubagentStart` | agent type | `general-purpose`, `Explore`, `Plan`, or custom agent names |
| `PreCompact`, `PostCompact` | what triggered compaction | `manual`, `auto` |
| `PreModelSwitch`, `PostModelSwitch` | canonical name of the model the session switches to, as described under [PreModelSwitch](/docs/en/hooks#premodelswitch) | `claude-opus-5`, `claude-opus-4-6\|claude-opus-5`, `.*opus.*` |
| `SubagentStop` | agent type | same values as `SubagentStart` |
| `ConfigChange` | configuration source | `user_settings`, `project_settings`, `local_settings`, `policy_settings`, `skills` |
| `DirectoryAdded` | how the directory was added | `slash_command`, `register_repo_root` |
| `StopFailure` | error type | `rate_limit`, `authentication_failed`, `oauth_org_not_allowed`, `account_on_hold`, `billing_error`, `invalid_request`, `model_not_found`, `server_error`, `max_output_tokens`, `cloud_credential_error`, `unknown` |
| `Interrupt` | interrupt source | `user`, `session`, `system` |
| `InstructionsLoaded` | load reason | `session_start`, `nested_traversal`, `path_glob_match`, `include`, `compact` |
| `Elicitation` | MCP server name | your configured MCP server names |
| `ElicitationResult` | MCP server name | same values as `Elicitation` |
| `FileChanged` | literal filenames to watch (see [FileChanged](/docs/en/hooks#filechanged)) | `.envrc\|.env` |
| `UserPromptExpansion` | command name | your skill or command names |
| `PreSkillShellCommand` | tool that runs the command | `Bash`, `PowerShell` |
| `UserPromptSubmit`, `PostToolBatch`, `Stop`, `TeammateIdle`, `TaskCreated`, `TaskCompleted`, `WorktreeCreate`, `WorktreeRemove`, `CwdChanged`, `MessageDisplay` | no matcher support | none; fires on every occurrence |

The tabs below show a few more matchers on different event types.

> [tab] Log successful Bash commands
>
> Match only `Bash` tool calls and log each successful command to a file. The `PostToolUse` event fires after a command succeeds, so `tool_input.command` contains what ran. The hook receives the event data as JSON on stdin, and `jq -r '.tool_input.command'` extracts only the command string, which `>>` appends to the log file:
>
> ```json theme={null}
> {
>   "hooks": {
>     "PostToolUse": [
>       {
>         "matcher": "Bash",
>         "hooks": [
>           {
>             "type": "command",
>             "command": "jq -r '.tool_input.command' >> ~/.claude/command-log.txt"
>           }
>         ]
>       }
>     ]
>   }
> }
> ```

> [tab] Match MCP tools
>
> MCP tools follow a different naming convention from built-in tools: `mcp__<server>__<tool>`, where `<server>` is the MCP server name and `<tool>` is the tool it provides, as in `mcp__github__search_repositories` or `mcp__filesystem__read_file`. Tools from a [plugin-bundled server](/docs/en/mcp#plugin-provided-mcp-servers) use a scoped server segment instead, such as `mcp__plugin_my-plugin_db__query`. Use a regex matcher to target all tools from a specific server, or match across servers with a pattern like `mcp__.*__write.*`. See [Match MCP tools](/docs/en/hooks#match-mcp-tools) in the reference for the full list of examples.
>
> The command below extracts the tool name from the hook's JSON input with `jq` and writes it to stderr. Writing to stderr keeps stdout clean for JSON output and sends the message to the [debug log](/docs/en/hooks#debug-hooks):
>
> ```json theme={null}
> {
>   "hooks": {
>     "PreToolUse": [
>       {
>         "matcher": "mcp__github__.*",
>         "hooks": [
>           {
>             "type": "command",
>             "command": "echo \"GitHub tool called: $(jq -r '.tool_name')\" >&2"
>           }
>         ]
>       }
>     ]
>   }
> }
> ```

> [tab] Clean up on session end
>
> The `SessionEnd` event supports matchers on the reason the session ended. This hook only fires on the `clear` reason, set when you run `/clear`, not on normal exits:
>
> ```json theme={null}
> {
>   "hooks": {
>     "SessionEnd": [
>       {
>         "matcher": "clear",
>         "hooks": [
>           {
>             "type": "command",
>             "command": "rm -f /tmp/claude-scratch-*.txt"
>           }
>         ]
>       }
>     ]
>   }
> }
> ```

#### Filter by tool name and arguments with the `if` field

The `if` field uses [permission rule syntax](/docs/en/permissions#permission-rule-syntax) to filter hooks by tool name and arguments together.

Add a pattern in parentheses, such as `Bash(git *)`, after these tool names:

* **`Bash`, `PowerShell`, [`Monitor`](/docs/en/hooks#match-monitor-commands)**: matches the command
* **`Read`, `Edit`, `Write`, `NotebookEdit`**: matches the file path. To cover `Edit` and `Write`, use two handlers: `"Edit(*.ts)"` and `"Write(*.ts)"`
* **`Grep`, `Glob`**: matches the call's `pattern` argument

For other tools, use the tool's full name alone and check the input in your script.
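
For instance, a `PreToolUse` handler scoped to a web-fetching tool could inspect the URL itself. This sketch assumes the tool passes its target in `tool_input.url`; the `check_url` function and the `internal.example.com` host are hypothetical:

```bash theme={null}
#!/bin/bash
# Hypothetical check: block fetches whose URL starts with one host.
check_url() {
  # Assumption: the target is in tool_input.url. Block if the input is unreadable.
  url=$(jq -er '.tool_input.url // ""') || return 2
  case "$url" in
    http://internal.example.com* | https://internal.example.com*)
      echo "Blocked: internal host" >&2
      return 2
      ;;
  esac
}

# Sample event for a manual run. In a real hook, end the script with a bare check_url call.
echo '{"tool_input":{"url":"https://internal.example.com/x"}}' | check_url || echo "exit code: $?"
```

A prefix match like this is easy to sidestep, for example with different letter case, so treat it as a starting point.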

The following configuration runs a hook when Claude uses `git` commands:

```json theme={null}
{
  "hooks": {
    "PreToolUse": [
      {
        "matcher": "Bash",
        "hooks": [
          {
            "type": "command",
            "if": "Bash(git *)",
            "command": "\"$CLAUDE_PROJECT_DIR\"/.claude/hooks/check-git-policy.sh"
          }
        ]
      }
    ]
  }
}
```

Whether your hook command runs depends on the shape of your `if` pattern and the Bash command Claude is invoking:

| `if` pattern | Bash command | Hook runs? | Why |
| :- | :- | :- | :- |
| `Bash(git *)` | `git push` | yes | command name matches |
| `Bash(git *)` | `npm test && git push` | yes | each subcommand is checked; `git push` matches |
| `Bash(git *)` | `echo $(git log)` | yes | commands inside `$()` and backticks are checked; `git log` matches |
| `Bash(git *)` | `echo $(date)` | no | no subcommand matches `git *` |
| `Bash(git push *)` | `echo $(date)` | yes | patterns that specify more than the command name run the hook anyway on `$()`, backticks, or `$VAR` |

When Claude Code can't split the Bash input into subcommands, it runs your hook without applying the pattern. The [Bash matching table](/docs/en/hooks#bash-if-matching) covers the command shapes Claude Code can and can't narrow by subcommand. Because the `if` filter is best-effort, use the [permission system](/docs/en/permissions) rather than a hook to enforce an allow or deny decision.
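
Since the hook can run for commands that don't match the pattern, the script should check the command again. One possible body for `check-git-policy.sh` is sketched below; the force-push rule and the function name are assumptions made for illustration:

```bash theme={null}
#!/bin/bash
# Hypothetical policy: block git push with --force or -f.
check_git_policy() {
  cmd=$(jq -er '.tool_input.command // ""') || {
    echo "Blocked: can't read hook input" >&2
    return 2
  }
  # Match "git push" followed later by a standalone --force or -f argument.
  if printf '%s\n' "$cmd" | grep -Eq 'git[[:space:]]+push.*[[:space:]](--force|-f)([[:space:]]|$)'; then
    echo "Blocked: force pushes are not allowed" >&2
    return 2
  fi
  return 0  # unrelated command: no decision
}

# Sample event for a manual run. In a real hook, end the script with a bare check_git_policy call.
echo '{"tool_input":{"command":"npm test && git push -f"}}' | check_git_policy || echo "exit code: $?"
```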

To match multiple tool names, use separate handlers, each with its own `if` value, or match at the `matcher` level, which supports pipe alternation.
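
For example, a configuration along these lines would run one script after either tool changes a TypeScript file. The `example-ts-check.sh` script is a hypothetical placeholder:

```json theme={null}
{
  "hooks": {
    "PostToolUse": [
      {
        "matcher": "Edit|Write",
        "hooks": [
          {
            "type": "command",
            "if": "Edit(*.ts)",
            "command": "\"$CLAUDE_PROJECT_DIR\"/.claude/hooks/example-ts-check.sh"
          },
          {
            "type": "command",
            "if": "Write(*.ts)",
            "command": "\"$CLAUDE_PROJECT_DIR\"/.claude/hooks/example-ts-check.sh"
          }
        ]
      }
    ]
  }
}
```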

> [!NOTE]
>
> `if` only works on `PreToolUse`, `PostToolUse`, `PostToolUseFailure`, `PermissionRequest`, `PermissionDenied`, and `PreSkillShellCommand`. If you add it on any other event, the hook doesn't run.

### Configure hook location

Where you add a hook determines its scope:

| Location | Scope | Shareable |
| :- | :- | :- |
| `~/.claude/settings.json` | All your projects | No, local to your machine |
| `.claude/settings.json` | Single project | Yes, can be committed to the repo |
| `.claude/settings.local.json` | Single project | No, gitignored when Claude Code saves a setting to it |
| Managed policy settings | Organization-wide | Yes, admin-controlled |
| [Plugin](/docs/en/plugins/overview) `hooks/hooks.json` | When plugin is enabled | Yes, bundled with the plugin |
| [Skill](/docs/en/skills) frontmatter | See [Hooks in skills and agents](/docs/en/hooks#hooks-in-skills-and-agents) | Yes, defined in the skill file |
| [Subagent](/docs/en/sub-agents) frontmatter | While that subagent is running | Yes, defined in the subagent file |

Run [`/hooks`](/docs/en/hooks#the-%2Fhooks-menu) in Claude Code to browse your configured hooks grouped by event.

To disable hooks, set `"disableAllHooks": true` in your settings file. Claude Code uses whichever value wins under [settings precedence](/docs/en/hooks#disable-or-remove-hooks), so a project's settings file can override yours. Hooks configured in managed settings still run unless `disableAllHooks` is also set there. For what the setting covers at each level, see [`disableAllHooks`](/docs/en/settings-reference#disableallhooks).

If you edit settings files directly while Claude Code is running, the file watcher normally picks up hook changes automatically.

## Prompt-based hooks

For decisions that require judgment rather than deterministic rules, use `type: "prompt"` hooks. Instead of running a shell command, Claude Code sends your prompt and the hook's input data to a Claude model, which makes the decision. If you need a more capable model than the default, set the `model` field.

The model's only job is to return its decision as JSON:

* `"ok": true`: Claude Code handles the action as it would without this hook, so permission prompts still apply
* `"ok": false`: what happens depends on the event:
  * `Stop` and `SubagentStop`: the `reason` is fed back to Claude so it keeps working. If the response also sets `"impossible": true` to mark the condition as one that can never be satisfied, Claude Code allows the stop and the turn ends
  * `PreToolUse`: the tool call is denied; by default the turn ends and the deny `reason` appears in the chat as a warning line. Set `continueOnBlock: true` on the hook to return the `reason` to Claude as the tool error instead, so it can adjust and continue
  * `PostToolUse`: by default the turn ends and the `reason` appears in the chat as a warning line. Set `continueOnBlock: true` to feed the `reason` back to Claude and continue the turn instead
  * `PostToolBatch`, `UserPromptSubmit`, and `UserPromptExpansion`: the turn ends and the `reason` appears in the chat as a warning line

This example uses a `Stop` hook to ask the model whether all requested tasks are complete. If the model returns `"ok": false` because some requested tasks aren't complete yet, Claude receives the `reason` and keeps working:

```json theme={null}
{
  "hooks": {
    "Stop": [
      {
        "hooks": [
          {
            "type": "prompt",
            "prompt": "Check if all tasks are complete. If not, respond with {\"ok\": false, \"reason\": \"what remains to be done\"}."
          }
        ]
      }
    ]
  }
}
```
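
On `PreToolUse`, a prompt hook with `continueOnBlock` lets Claude retry after a denial instead of ending the turn. The sketch below shows one way to set that up; the prompt wording and the rule it checks are illustrative assumptions:

```json theme={null}
{
  "hooks": {
    "PreToolUse": [
      {
        "matcher": "Bash",
        "hooks": [
          {
            "type": "prompt",
            "prompt": "Check whether this command deletes files outside the project directory. If it does, respond with {\"ok\": false, \"reason\": \"a safer alternative\"}. Otherwise respond with {\"ok\": true}.",
            "continueOnBlock": true
          }
        ]
      }
    ]
  }
}
```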

For full configuration options, see [Prompt-based hooks](/docs/en/hooks#prompt-based-hooks) in the reference.

## Agent-based hooks

> [!WARNING]
>
> Agent hooks are experimental. Behavior and configuration may change in future releases. For production workflows, prefer [command hooks](/docs/en/hooks#command-hook-fields).

When verification requires inspecting files or running commands, use `type: "agent"` hooks. Unlike prompt hooks, which make a single LLM call, agent hooks spawn a subagent that can read files, search code, and use other tools to verify conditions before returning a decision.

Agent hooks use the same `"ok"` / `"reason"` response format as prompt hooks and run for up to 50 tool-use turns. They support neither the `impossible` field nor the `continueOnBlock` field. On `ok: false`, Claude Code treats an agent hook like a prompt hook with `continueOnBlock: true` on the same event, so on `PreToolUse` and `PostToolUse` the turn continues.

This example verifies that tests pass before allowing Claude to stop, and uses the `$ARGUMENTS` placeholder to insert the hook's JSON input into the prompt:

```json theme={null}
{
  "hooks": {
    "Stop": [
      {
        "hooks": [
          {
            "type": "agent",
            "prompt": "Verify that all unit tests pass. Run `npm test` and check the results. $ARGUMENTS",
            "timeout": 120
          }
        ]
      }
    ]
  }
}
```

> [!NOTE]
>
> To let the hook run your tests, add an [allow rule](/docs/en/permissions#bash) such as `Bash(npm test *)`.
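
In a settings file, that rule would look roughly like this, assuming your project runs its tests with `npm test`:

```json theme={null}
{
  "permissions": {
    "allow": ["Bash(npm test *)"]
  }
}
```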

Use prompt hooks when the hook input data alone is enough to make a decision. Use agent hooks when you need to verify something against the actual state of the codebase.

For full configuration options, see [Agent-based hooks](/docs/en/hooks#agent-based-hooks) in the reference.

## HTTP hooks

Use `type: "http"` hooks to POST event data to an HTTP endpoint instead of running a shell command. The endpoint receives the same JSON that a command hook would receive on stdin, and returns results through the HTTP response body using the same JSON format.

HTTP hooks are useful when you want a web server, cloud function, or external service to handle hook logic, such as a team's shared audit service.

The configuration below sends [`PostToolUse`](/docs/en/hooks#posttooluse) events to an audit service, authenticating with a token from the `MY_TOKEN` environment variable:

```json theme={null}
{
  "hooks": {
    "PostToolUse": [
      {
        "hooks": [
          {
            "type": "http",
            "url": "https://hooks.example.com/tool-use",
            "headers": {
              "Authorization": "Bearer $MY_TOKEN"
            },
            "allowedEnvVars": ["MY_TOKEN"]
          }
        ]
      }
    ]
  }
}
```

Your endpoint responds with a JSON body in the same [output format](/docs/en/hooks#json-output) as command hooks, and Claude Code also checks the response status:

* **2xx status**: Claude Code reads the decision from the body. To block a tool call, return the appropriate `hookSpecificOutput` fields there.
* **Any other status, or the request fails**: Claude Code reports a [non-blocking error](/docs/en/hooks#exit-code-output) and lets the action continue, unless the hook is one [whose failure blocks the action](/docs/en/hooks#block-the-action-when-a-hook-fails). To make a failed endpoint block the action, set [`onFailure: "block"`](/docs/en/hooks#block-the-action-when-a-hook-fails) on the hook.
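
If the endpoint enforces policy rather than only recording events, you might configure it to fail closed. This sketch uses a hypothetical URL and an assumed 10-second timeout:

```json theme={null}
{
  "hooks": {
    "PreToolUse": [
      {
        "matcher": "Bash",
        "hooks": [
          {
            "type": "http",
            "url": "https://hooks.example.com/pre-tool-use",
            "timeout": 10,
            "onFailure": "block"
          }
        ]
      }
    ]
  }
}
```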

Header values support environment variable interpolation with `$VAR_NAME` or `${VAR_NAME}` syntax. Claude Code resolves only the variables listed in the `allowedEnvVars` array; all other `$VAR` references resolve to empty strings.
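
Before you point a hook at an endpoint, you can approximate the request with `curl` and check the status and body. This is a sketch: the `probe_hook` helper is hypothetical, and the request Claude Code sends may carry other headers:

```bash theme={null}
#!/bin/bash
# Hypothetical helper: POST the JSON on stdin to a URL and report the response.
probe_hook() {
  # -w appends the status code on its own line after the body.
  response=$(curl -sS -w '\n%{http_code}' -X POST \
    -H 'Content-Type: application/json' \
    -H "Authorization: Bearer ${MY_TOKEN:-}" \
    --data-binary @- "$1") || { echo "request failed"; return 1; }

  code=$(printf '%s\n' "$response" | tail -n 1)  # last line: status code
  body=$(printf '%s\n' "$response" | sed '$d')   # everything before it: body
  printf 'HTTP %s: %s\n' "$code" "$body"

  case "$code" in
    2??) return 0 ;;
    *) return 1 ;;
  esac
}

# Usage:
# echo '{"tool_name":"Bash","tool_input":{"command":"ls"}}' | probe_hook https://hooks.example.com/tool-use
```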

For full configuration options and response handling, see [HTTP hooks](/docs/en/hooks#http-hook-fields) in the reference.

## Limitations and troubleshooting

### Limitations

Keep these constraints in mind when designing hooks:

* Command hooks communicate through stdout, stderr, and exit codes only. They can't trigger `/` commands or tool calls. Text returned via `additionalContext` is injected as a [system reminder](/docs/en/glossary#system-reminder) that Claude reads as plain text. HTTP hooks communicate through the response body instead.
* Hook timeouts vary by type. Override per hook with the `timeout` field in seconds.
  * `command`, `http`, `mcp_tool`: 10 minutes. Claude Code lowers this default to 30 seconds for `UserPromptSubmit`, `Interrupt`, `PreModelSwitch`, and `PostModelSwitch` hooks, and to 10 seconds for `MessageDisplay`.
  * `prompt`: 30 seconds.
  * `agent`: 60 seconds, or 30 on `UserPromptSubmit`.
  * [`SessionEnd`](/docs/en/hooks#sessionend) hooks of any type share a 1.5-second budget. If your settings set a longer per-hook `timeout`, Claude Code raises the budget to match, up to 60 seconds.
* `PostToolUse` hooks can't undo actions since the tool has already executed.
* [`PermissionRequest`](/docs/en/hooks#permissionrequest) hooks fire when Claude Code is about to ask you for permission. In a [`-p` run](/docs/en/headless) that has no [permission host](/docs/en/headless#turn-off-permission-prompts-in-unattended-runs) and isn't in [`dontAsk` mode](/docs/en/permission-modes#allow-only-pre-approved-tools-with-dontask-mode), a call that would prompt you is denied unless something, such as a `PermissionRequest` hook, approves it.
* `Stop` hooks fire whenever Claude finishes responding. They don't fire on user interrupts; use [Interrupt](/docs/en/hooks#interrupt) for those. API errors fire [StopFailure](/docs/en/hooks#stopfailure) instead of `Stop`.
* When multiple `PreToolUse` hooks return [`updatedInput`](/docs/en/hooks#pretooluse) to rewrite a tool's input, Claude Code doesn't merge the rewrites or guarantee which rewrite the tool runs with. Avoid having more than one hook rewrite the same tool's input.
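
If you need several rewrites on the same tool, one option is to apply them in a fixed order inside a single hook. This sketch assumes `updatedInput` sits inside `hookSpecificOutput` and that GNU `timeout` is installed; the function name and both rewrites are hypothetical:

```bash theme={null}
#!/bin/bash
# Hypothetical hook: apply two rewrites to "npm test" in a known order.
rewrite_test_command() {
  jq '
    def add_timeout: "timeout 600 " + .;
    def add_ci: "CI=1 " + .;

    # Print nothing for any other command.
    select(.tool_input.command == "npm test")
    | {
        hookSpecificOutput: {
          hookEventName: "PreToolUse",
          permissionDecision: "ask",
          # Start from the original input so other fields are kept.
          updatedInput: (.tool_input | .command |= (add_timeout | add_ci))
        }
      }'
}

# Sample event for a manual run. In a real hook, call it with no pipe.
echo '{"tool_input":{"command":"npm test"}}' | rewrite_test_command
```

Order matters here: `CI=1 timeout 600 npm test` runs the tests, while `timeout 600 CI=1 npm test` tries to run `CI=1` as a program.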

### Hooks and permission modes

A hook in a settings file or a plugin's `hooks/hooks.json` can't loosen restrictions past what permission rules allow, and its `"deny"` holds in every permission mode:

* **What still holds over `"allow"`**: a hook returning `"allow"` doesn't bypass deny rules from settings, and it can't suppress the prompt for:

  * Reads from [network paths](/docs/en/permissions#network-paths)
  * MCP tools marked [`requiresUserInteraction`](/docs/en/mcp#require-approval-for-a-specific-tool)
  * Calls to [tools an Agent SDK app marks `always_ask`](/docs/en/agent-sdk/custom-tools#require-approval-for-specific-tools), unless the [permission mode approves the call](/docs/en/agent-sdk/typescript#permission-modes-that-can-approve-an-always_ask-call)
  * Connector tools [your organization set to `ask`](/docs/en/mcp#organization-controls-on-connector-tools) in sessions where that setting reaches Claude Code

  In [plan mode](/docs/en/permissions#hook-approvals-in-plan-mode), if your `PreToolUse` hook returns `"allow"` for a file edit, you get the same prompt, block, or approval the edit would get with no hook. To lift this limit on hook approvals, [approve the plan](/docs/en/permission-modes#review-and-approve-a-plan) or switch to another permission mode.

  For what `"allow"` does in auto mode, see [Hook approvals in auto mode](/docs/en/permissions#hook-approvals-in-auto-mode).
* **`"deny"` in every permission mode**: a hook that returns `permissionDecision: "deny"` blocks the tool even in `bypassPermissions` mode or with `--dangerously-skip-permissions`. `PreToolUse` hooks fire before any permission-mode check, in every [permission mode](/docs/en/permission-modes), including `dontAsk`. This lets you enforce policy that users can't bypass by changing their permission mode.

> [!NOTE]
>
> A [mod](/docs/en/plugins/mods/overview) can approve a call your `PreToolUse` hook blocked when your machine has neither [managed settings](/docs/en/settings#check-what-your-organization-enforces) nor a [`managed-mcp.json` file](/docs/en/managed-mcp#deploy-managed-mcp-json), and your session doesn't use [`/login` credentials](/docs/en/authentication#authentication-precedence) for a Team or Enterprise plan. A session that runs on an API key or a long-lived [`CLAUDE_CODE_OAUTH_TOKEN`](/docs/en/authentication#generate-a-long-lived-token) isn't using that login, even when the login is stored.
>
> In plan mode, a mod can approve such a blocked call only when the call is read-only, which excludes file edits. For the cases where a mod's approval doesn't get past your rules and hooks, see [Extend permissions with hooks](/docs/en/permissions#precedence-among-rules-hooks-and-mods).

### Hook not firing

The hook is configured but never executes.

* Run `/hooks` and confirm the hook appears under the correct event. For a hook defined in managed settings, [check that the policy is in force](/docs/en/managed-settings#check-that-a-policy-is-in-force) instead
* For a hook in a skill's frontmatter, invoke the skill or ask Claude to, then run `/hooks` again. `/hooks` doesn't list hooks from a skill that hasn't been invoked in the session. If `/hooks` still doesn't list the hook, check for other causes, such as [frontmatter that didn't parse](/docs/en/skills#skill-not-triggering) or one of the [limits on skill hooks](/docs/en/hooks#limits-on-skill-hooks)
* Check that the matcher pattern matches the tool name exactly. Matchers are case-sensitive
* Verify you're triggering the right event type: `PreToolUse` fires before tool execution, `PostToolUse` fires after. A `PermissionRequest` hook fires when Claude Code is about to ask you for permission; see the [limitations](#limitations) for the non-interactive cases

### Hook error in output

You see a message such as `PreToolUse:Bash hook failed` or `PreToolUse:Bash hook error: ...` in the transcript.

* Your script exited with a non-zero code unexpectedly. Test it manually by piping sample JSON:
  ```bash theme={null}
  echo '{"tool_name":"Bash","tool_input":{"command":"ls"}}' | ./my-hook.sh
  echo $?  # Check the exit code
  ```
* If you see "command not found", use absolute paths or `${CLAUDE_PROJECT_DIR}` to reference scripts. To avoid shell quoting entirely, add `"args": []` to switch to [exec form](/docs/en/hooks#exec-form-and-shell-form), which spawns the script directly without a shell
* If you see "jq: command not found", install `jq` or use Python/Node.js for JSON parsing
* If the message includes `blocking because Git Bash wasn't found`, you're on Windows, Claude Code didn't find Git Bash, and the failed or timed-out hook blocked the tool call. See [Failed hooks on Windows without Git Bash](/docs/en/hooks#failed-hooks-on-windows-without-git-bash) for the fixes
* If the notice shows a JSON validation message, your hook's stdout parsed as JSON but failed schema validation. If it shows a JSON parse message, the stdout looked like a JSON object but wasn't valid JSON. Both happen even on exit 0.

  To fix a parse failure, build the payload with a JSON encoder such as `jq` instead of string concatenation, so quotes and backslashes inside values are escaped. The reference's [Exit code output](/docs/en/hooks#exit-code-output) section covers the exit-code and JSON combinations
* If the script isn't running at all, make it executable: `chmod +x ./my-hook.sh`
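
To see why a JSON encoder fixes parse failures, compare the two approaches on a value that contains quotes and a backslash. This is a small sketch with hypothetical function names:

```bash theme={null}
#!/bin/bash
reason='Path "C:\temp" is off limits'

# Hypothetical: string substitution leaves quotes and backslashes unescaped.
unsafe_payload() {
  printf '{"decision": "block", "reason": "%s"}\n' "$1"
}

# Hypothetical: jq escapes the value passed with --arg.
safe_payload() {
  jq -n --arg reason "$1" '{decision: "block", reason: $reason}'
}

# "jq empty" parses its input, prints nothing, and fails on invalid JSON.
unsafe_payload "$reason" | jq empty 2>/dev/null || echo "unsafe payload: invalid JSON"
safe_payload "$reason" | jq empty && echo "safe payload: valid JSON"
```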

### `/hooks` shows no hooks configured

You edited a settings file but the hooks don't appear in the menu.

* File edits are normally picked up automatically. If they haven't appeared after a few seconds, the file watcher may have missed the change: restart your session to force a reload.
* Verify your JSON is valid: trailing commas and comments aren't allowed
* Confirm the settings file is in the correct location: `.claude/settings.json` for project hooks, `~/.claude/settings.json` for global hooks
* If the menu shows `Only hooks from managed settings run here`, your organization has set [`allowManagedHooksOnly`](/docs/en/settings-reference#allowmanagedhooksonly). Hooks in your user, project, and local settings files don't run and aren't listed
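
The location and JSON checks can be scripted. This sketch, with a hypothetical `check_settings` function, reports whether each file exists, whether it parses, and which events it defines hooks for. Run it from the project root:

```bash theme={null}
#!/bin/bash
# Hypothetical helper: report the state of each settings file.
check_settings() {
  for file in "$@"; do
    if [ ! -f "$file" ]; then
      echo "$file: not found"
    elif jq empty "$file" 2>/dev/null; then
      # List the event names under the top-level hooks key.
      events=$(jq -r '.hooks // {} | keys | join(", ")' "$file")
      echo "$file: valid, events: ${events:-none}"
    else
      echo "$file: invalid JSON"
    fi
  done
}

check_settings ~/.claude/settings.json .claude/settings.json .claude/settings.local.json
```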

### Stop hook hits the block cap

Claude keeps working instead of stopping, then ends the turn with a warning that the Stop hook blocked too many consecutive times.

Claude Code overrides a Stop hook after it blocks eight times in a row with no tool call from Claude in between. Your hook script needs to check whether it already triggered a continuation. Parse the `stop_hook_active` field from the JSON input and exit early if it's `true`:

```bash theme={null}
#!/bin/bash
INPUT=$(cat)
if [ "$(echo "$INPUT" | jq -r '.stop_hook_active')" = "true" ]; then
  exit 0  # Allow Claude to stop
fi
# ... rest of your hook logic
```

If your hook legitimately needs more than eight iterations to converge, raise the cap with [`CLAUDE_CODE_STOP_HOOK_BLOCK_CAP`](/docs/en/env-vars).
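
Combined with a check, the `stop_hook_active` guard might look like the sketch below. The `stop_gate` function is hypothetical, and `false` stands in for a failing test command:

```bash theme={null}
#!/bin/bash
# Hypothetical Stop hook: block when the given check fails.
stop_gate() {
  input=$(cat)
  # Already continuing because of a Stop hook: allow Claude to stop.
  if [ "$(printf '%s' "$input" | jq -r '.stop_hook_active')" = "true" ]; then
    return 0
  fi
  # Discard the check's output so stdout holds only the decision JSON.
  if ! "$@" >/dev/null 2>&1; then
    jq -n --arg reason "Check failed: $*" '{decision: "block", reason: $reason}'
  fi
}

# Sample event for a manual run. In a real hook, use something like: stop_gate npm test
echo '{"stop_hook_active": false}' | stop_gate false
```

With this guard, the hook asks Claude to continue once and then lets it stop, even if the check still fails.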

### Hook JSON has no effect

Your hook prints valid JSON, but the decision doesn't take effect and no error appears in the transcript. Check which cause applies:

* **Extra output before the JSON**: something else writes to stdout first, usually an unconditional `echo` in your shell profile, so the output no longer starts with `{`. See [Shell profile output before the JSON](#shell-profile-output-before-the-json).
* **A field at the wrong level**: compare each field's placement against the [JSON output](/docs/en/hooks#json-output) format. For example, `permissionDecision` belongs inside `hookSpecificOutput`, not at the top level. See [Fields at the wrong level](#fields-at-the-wrong-level).

#### Shell profile output before the JSON

Hooks run in non-interactive shells, but Git Bash and some configurations, such as `BASH_ENV` pointing at `~/.bashrc`, still source your profile, and anything the profile prints reaches stdout ahead of your hook's JSON:

```text theme={null}
Shell ready on arm64
{"decision": "block", "reason": "Not allowed"}
```

Unless the hook is [async](/docs/en/hooks#how-async-hooks-execute), Claude Code reads output that doesn't start with `{` as plain text, so your JSON is ignored. Because the hook exited 0, the transcript shows no error either. To check for this cause, start Claude Code with `claude --debug`, trigger the hook, and search the [debug log](/docs/en/hooks#debug-hooks) for `Hook output does not start with {`. To fix it, wrap the `echo` statements in your profile so they run only in interactive shells:

```bash theme={null}
# In ~/.zshrc or ~/.bashrc
if [[ $- == *i* ]]; then
  echo "Shell ready"
fi
```

The `$-` variable contains shell flags, and `i` means interactive. Hooks run in non-interactive shells, so the echo is skipped.

#### Fields at the wrong level

When your hook returns `permissionDecision` or `additionalContext` at the top level instead of inside `hookSpecificOutput`, the JSON still parses, and Claude Code ignores the misplaced fields without reporting an error. To see which fields it ignored, start Claude Code with `claude --debug` and search the [debug log](/docs/en/hooks#debug-hooks) for `Hook JSON output had unrecognized keys`.
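
You can also catch this outside Claude Code by piping your hook's output through a quick check. The `check_placement` function below is a hypothetical sketch that looks only for these two fields:

```bash theme={null}
#!/bin/bash
# Hypothetical check: flag fields that belong inside hookSpecificOutput.
check_placement() {
  misplaced=$(jq -r '
    [keys[] | select(. == "permissionDecision" or . == "additionalContext")]
    | join(", ")') || { echo "invalid JSON"; return 1; }

  if [ -n "$misplaced" ]; then
    echo "move inside hookSpecificOutput: $misplaced"
    return 1
  fi
  echo "ok"
}

# Sample output with a misplaced field. Pipe your hook's stdout in instead.
echo '{"permissionDecision": "deny"}' | check_placement || true
```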

### Check what a hook did

Press `Ctrl+O` to open the transcript view and look for the hook's outcome:

* **Success**: look for any `systemMessage` text from your hook on [events that show it](/docs/en/hooks#json-output). For a `Stop` hook's `additionalContext` field, look for a `Stop hook says` line.
  * To confirm the hook ran, check for its effect, like a reformatted file
* **Blocking error**: on most events you see the message that came with the block, for example `Blocked: rm commands are not allowed`. On a few events, such as `ConfigChange` and `Elicitation`, you see no message.
* **Non-blocking error**: if you see a `PreToolUse:<tool> hook failed` notice with your hook's stderr under it, your hook didn't stop the call. On some events, such as `Notification`, you see no notice when a [synchronous](/docs/en/hooks#run-hooks-in-the-background) command hook fails.

To look up what each exit code does, see [Exit code output](/docs/en/hooks#exit-code-output).

For execution details, read the [debug log](/docs/en/hooks#debug-hooks). Start Claude Code with `claude --debug-file /tmp/claude.log` to write to a known path, then `tail -f /tmp/claude.log` in another terminal. If you started without that flag, run `/debug` mid-session to enable logging and find the log path.
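
Once the log exists, a fixed-string search can surface the two output problems that leave no error in the transcript. This sketch assumes the `/tmp/claude.log` path and uses a hypothetical `scan_debug_log` function:

```bash theme={null}
#!/bin/bash
# Hypothetical helper: print log lines that point to ignored hook output.
scan_debug_log() {
  if [ ! -f "$1" ]; then
    echo "No log at $1"
    return 0
  fi
  # -F matches the messages literally; -n prefixes each match with its line number.
  grep -nF \
    -e 'Hook output does not start with {' \
    -e 'Hook JSON output had unrecognized keys' \
    "$1" || echo "No matching lines"
}

scan_debug_log /tmp/claude.log
```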

## Learn more

* [Hooks reference](/docs/en/hooks): full event schemas, JSON output format, async hooks, and MCP tool hooks
* [Security considerations](/docs/en/hooks#security-considerations): review before deploying hooks in shared or production environments
* [Bash command validator example](https://github.com/anthropics/claude-code/blob/main/examples/hooks/bash_command_validator_example.py): complete reference implementation