# How Claude Code works
Source: https://code.claude.com/docs/en/how-claude-code-works

Understand the agentic loop, built-in tools, and how Claude Code interacts with your project.

Claude Code is an agentic assistant that runs in your terminal. While it excels at coding, it can help with anything you can do from the command line: writing docs, running builds, searching files, researching topics, and more.

This guide covers the core architecture, built-in capabilities, and [tips for working effectively](#work-effectively-with-claude-code). For step-by-step walkthroughs, see [Common workflows](/docs/en/common-workflows). For extensibility features like skills, MCP, and hooks, see [Extend Claude Code](/docs/en/features-overview).

## The agentic loop

When you give Claude a task, it works through three phases: **gather context**, **take action**, and **verify results**. These phases blend together. Claude uses tools throughout, whether searching files to understand your code, editing to make changes, or running tests to check its work.

![Diagram of the agentic loop: Your prompt leads to Claude gathering context, taking action, verifying results, and repeating until task complete. You can interrupt at any point.](https://mintcdn.com/claude-code/gL7ZNMqlDOLl_1GR/images/agentic-loop.svg?fit=max\&auto=format\&n=gL7ZNMqlDOLl_1GR\&q=85\&s=dfb74e217ab2560761b3813e66d2998f)

The loop adapts to what you ask. A question about your codebase might only need context gathering. A bug fix cycles through all three phases repeatedly. A refactor might involve extensive verification. Claude decides what each step requires based on what it learned from the previous step, chaining dozens of actions together and course-correcting along the way.

You're part of this loop too. You can interrupt at any point to steer Claude in a different direction, provide additional context, or ask it to try a different approach.

Two components power the agentic loop: [models](#models) that reason and [tools](#tools) that act. Claude Code is the layer around the model that provides the tools and manages the context the model sees. This surrounding layer is called the agentic harness.
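
The split between model, tools, and harness can be sketched in a few lines. This is a minimal illustration, not Claude Code's implementation: `run_loop`, the action format, the three toy tools, and the scripted stand-in for the model are all hypothetical.

```python
# Hypothetical in-memory project with one typo to fix.
files = {"greet.py": "print('helo')"}


def read(path):
    return files[path]


def edit(path):
    files[path] = files[path].replace("helo", "hello")
    return "edited"


def check(path):
    return "pass" if "hello" in files[path] else "fail"


def scripted_model(context):
    """Hypothetical stand-in for the model: picks a step from the last result."""
    source, result = context[-1]
    if source == "user":
        return {"tool": "read", "arg": "greet.py"}   # gather context
    if source == "read" or result == "fail":
        return {"tool": "edit", "arg": "greet.py"}   # take action
    if source == "edit":
        return {"tool": "check", "arg": "greet.py"}  # verify results
    return {"answer": "done"}


def run_loop(model, tools, prompt, max_steps=10):
    """Hypothetical harness: runs tools and feeds each result back to the model."""
    context = [("user", prompt)]
    for _ in range(max_steps):
        action = model(context)
        if "answer" in action:
            return action["answer"], context
        result = tools[action["tool"]](action["arg"])
        context.append((action["tool"], result))
    raise RuntimeError("step limit reached")


tools = {"read": read, "edit": edit, "check": check}
answer, context = run_loop(scripted_model, tools, "fix the typo")
print(answer, [source for source, _ in context])
```

In this sketch the harness never decides what to do next. It only runs the requested tool and records the result, so a failed check sends the model back to editing without any special-case logic in the loop.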

### Models

Claude Code uses [Claude models](https://platform.claude.com/docs/en/models/overview) to understand your code and reason about tasks. Claude can read code in any language, understand how components connect, and figure out what needs to change to accomplish your goal. For complex tasks, it breaks work into steps, executes them, and adjusts based on what it learns.

When this guide says "Claude chooses" or "Claude decides," it's referring to the Claude model. To change or configure models, see [Model configuration](/docs/en/model-config).

### Tools

Tools are what make Claude Code agentic. Without tools, Claude can only respond with text. With tools, Claude can act: read your code, edit files, run commands, search the web, and interact with external services. Each tool use returns information that feeds back into the loop, informing Claude's next decision.

The built-in tools generally fall into five categories, each covering a different kind of action.

| Category | What Claude can do |
| - | - |
| **File operations** | Read files, edit code, create new files, rename and reorganize |
| **Search** | Find files by pattern, search content with regex, explore codebases |
| **Execution** | Run shell commands, start servers, run tests, use git |
| **Web** | Search the web, fetch documentation, look up error messages |
| **Code intelligence** | See type errors and warnings after edits, jump to definitions, find references (requires [code intelligence plugins](/docs/en/plugins/code-intelligence)) |

These are the primary capabilities. Claude also has tools for spawning subagents, asking you questions, and other orchestration tasks. See [Tools available to Claude](/docs/en/tools-reference) for the complete list.

Claude chooses which tools to use based on your prompt and what it learns along the way. When you say "fix the failing tests," Claude might:

1. Run the test suite to see what's failing
2. Read the error output
3. Search for the relevant source files
4. Read those files to understand the code
5. Edit the files to fix the issue
6. Run the tests again to verify

Each tool use gives Claude new information that informs the next step. This is the agentic loop in action.
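
The six steps above can be replayed by hand on a throwaway project to show how each result supplies the input for the next step. The files `calc.py` and `test_calc.py` are hypothetical, and the fix is hard-coded here, whereas Claude would work it out from the code it reads.

```python
import pathlib
import re
import subprocess
import sys
import tempfile

# Hypothetical project: add() has a bug that its test catches.
project = pathlib.Path(tempfile.mkdtemp())
(project / "calc.py").write_text("def add(a, b):\n    return a - b\n")
(project / "test_calc.py").write_text(
    "from calc import add\nassert add(2, 3) == 5, 'add is wrong'\n"
)


def run_tests():
    # -B skips bytecode caching so the second run sees the edited source.
    return subprocess.run(
        [sys.executable, "-B", "test_calc.py"],
        cwd=project,
        capture_output=True,
        text=True,
    )


# 1. Run the tests.
first = run_tests()
# 2. Read the error output to find the name of the failing function.
name = re.search(r"AssertionError: (\w+)", first.stderr).group(1)
# 3. Search for the file that defines it.
matches = [p for p in project.glob("*.py") if f"def {name}" in p.read_text()]
# 4. Read that file.
source = matches[0].read_text()
# 5. Edit it (hard-coded fix for this illustration).
matches[0].write_text(source.replace("a - b", "a + b"))
# 6. Run the tests again to verify.
second = run_tests()
print(first.returncode, second.returncode)
```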

**Extending the base capabilities:** The built-in tools are the foundation. You can extend what Claude knows with [skills](/docs/en/skills), connect to external services with [MCP](/docs/en/mcp), automate workflows with [hooks](/docs/en/hooks), and offload tasks to [subagents](/docs/en/sub-agents). These extensions form a layer on top of the core agentic loop. See [Extend Claude Code](/docs/en/features-overview) for guidance on choosing the right extension for your needs.

## What Claude can access

When you run `claude` in a directory, Claude Code gains access to:

* **Your project.** Files in your directory and subdirectories, plus files elsewhere, depending on your [permission mode](/docs/en/permission-modes).
* **Your terminal.** Any command you could run: build tools, git, package managers, system utilities, scripts. If you can do it from the command line, Claude can too, subject to your permission settings.
* **Your git state.** Current branch, uncommitted changes, and recent commit history.
* **Your [CLAUDE.md](/docs/en/memory).** A markdown file where you store project-specific instructions, conventions, and context that Claude should know every session. If your repository has an AGENTS.md for other coding agents, Claude [can read that](/docs/en/memory#agents-md) in place of a CLAUDE.md.
* **[Auto memory](/docs/en/memory#auto-memory).** Learnings Claude saves automatically as you work, like your preferences. The first 200 lines or 25KB of MEMORY.md, whichever comes first, load at session start while auto memory is on.
* **Extensions you configure.** [MCP servers](/docs/en/mcp) for external services, [skills](/docs/en/skills) for workflows, [subagents](/docs/en/sub-agents) for delegated work, and [Claude in Chrome](/docs/en/chrome) for browser interaction.

Because Claude can access your whole project, it can work across it. When you ask Claude to "fix the authentication bug," it searches for relevant files, reads them to understand the context, makes coordinated edits across them, runs tests to verify the fix, and commits the changes if you ask. Inline code assistants that only see the current file can't work this way.

## Environments and interfaces

An execution environment is the machine where Claude edits files and runs commands. An interface is where you send Claude prompts and see its work, such as the terminal or the desktop app.

### Execution environments

Claude Code can run in the following environments, which differ in where your code executes.

| Environment | Where code runs | Use case |
| - | - | - |
| **Local** | Your machine | Default. Full access to your files, tools, and environment |
| **Cloud** | Anthropic-managed VMs, or [self-hosted environments](/docs/en/self-hosted-environments) your organization operates | Offload tasks, work on repos you don't have locally |
| **SSH** | A remote machine that you can log in to over SSH, such as a dev box or your own VM | Work on that machine's code from the desktop app, in an [SSH session](/docs/en/desktop-ssh) |
| **Remote Control** | Your machine, controlled from a browser | Use the web UI while execution and your files stay local |

### Interfaces

You can access Claude Code through the terminal, the [desktop app](/docs/en/desktop), [IDE extensions](/docs/en/vs-code), [claude.ai/code](https://claude.ai/code), [Remote Control](/docs/en/remote-control), and [CI/CD pipelines](/docs/en/github-actions). See [Use Claude Code everywhere](/docs/en/overview#use-claude-code-everywhere) for the full list.

## Work with sessions

Claude Code saves your conversation locally as you work. Each message, tool use, and result is written to a plaintext JSONL file under `~/.claude/projects/`, which enables [rewinding](#undo-changes-with-checkpoints), [resuming, and forking](#resume-or-fork-sessions) sessions. Claude Code also snapshots the files Claude edits. For paths, retention, and how to clear this data, see [application data in `~/.claude`](/docs/en/claude-directory#application-data).
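
JSONL stores one JSON object per line, so new events can be appended without rewriting the file. A minimal sketch of writing and reading such a log follows. The file name and the `kind` and `text` fields are hypothetical and are not the schema Claude Code uses.

```python
import json
import pathlib
import tempfile
from collections import Counter


def append_event(path, event):
    # Each event becomes one line; earlier lines are never modified.
    with path.open("a", encoding="utf-8") as f:
        f.write(json.dumps(event) + "\n")


def read_events(path):
    # Parsing line by line rebuilds the events in the order they happened.
    with path.open(encoding="utf-8") as f:
        return [json.loads(line) for line in f if line.strip()]


# Hypothetical file name and record fields.
log = pathlib.Path(tempfile.mkdtemp()) / "session.jsonl"
append_event(log, {"kind": "message", "text": "fix the failing tests"})
append_event(log, {"kind": "tool_use", "text": "npm test"})
append_event(log, {"kind": "result", "text": "1 failing"})

events = read_events(log)
counts = Counter(event["kind"] for event in events)
print(counts)
```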

**Sessions are independent.** Each new session starts with a fresh context window, without the conversation history from previous sessions. Claude can persist learnings across sessions using [auto memory](/docs/en/memory#auto-memory), and you can add your own persistent instructions in [CLAUDE.md](/docs/en/memory).

### Work across branches

Each Claude Code conversation is a session tied to your current directory. The `/resume` picker shows sessions from the current worktree by default, with keyboard shortcuts to widen the list to other worktrees or projects. See [Manage sessions](/docs/en/sessions#use-the-session-picker) for the full list of picker shortcuts and how name resolution works.

Claude sees your current branch's files. When you switch branches, Claude sees the new branch's files, but your conversation history stays the same.

Since sessions are tied to directories, you can run parallel Claude sessions by using [git worktrees](/docs/en/worktrees), which create separate directories for individual branches.
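
As a sketch, the helper below prints the commands for one worktree per branch, each with its own `claude` session. The helper, the repository name `myapp`, the branch names, and the sibling-directory layout are hypothetical; `git worktree add -b` creates a new branch and checks it out in the given directory.

```python
import shlex


def worktree_commands(repo_name, branch):
    """Hypothetical helper: commands to start a session in a new worktree."""
    # Assumed layout: a sibling directory named after the repo and branch.
    directory = f"../{repo_name}-{branch.replace('/', '-')}"
    return [
        shlex.join(["git", "worktree", "add", "-b", branch, directory]),
        f"cd {shlex.quote(directory)} && claude",
    ]


# Hypothetical repository and branch names.
plans = {b: worktree_commands("myapp", b) for b in ["feature-a", "fix/login"]}
for commands in plans.values():
    print("\n".join(commands))
```

Run each pair from the repository root in its own terminal. Because each branch has its own directory, the two sessions edit separate copies of the files.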

### Resume or fork sessions

Resuming a session with `claude --continue` or `claude --resume` reopens it under the same session ID and appends new messages to the existing conversation. Forking with `--fork-session` or `/branch` copies the history into a new session ID, leaving the original unchanged.

![Diagram of session continuity: resume continues the same session, fork creates a new branch with a new ID.](https://mintcdn.com/claude-code/YB7cfQ3GGHWloF2k/images/session-continuity.svg?fit=max\&auto=format\&n=YB7cfQ3GGHWloF2k\&q=85\&s=958e2fd66c1ea78c8f6f0c3125ffe986)
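
The difference between resuming and forking comes down to appending in place versus copying first. A minimal sketch, assuming a hypothetical in-memory store keyed by session ID (the `resume` and `fork` functions and the ID format are illustrative only):

```python
import uuid

# Hypothetical store: session ID -> list of messages.
sessions = {"original": ["fix the login bug"]}


def resume(session_id, message):
    # Same ID: the new message extends the existing history.
    sessions[session_id].append(message)
    return session_id


def fork(session_id, message):
    # New ID: the history is copied, so the original stays unchanged.
    new_id = str(uuid.uuid4())
    sessions[new_id] = sessions[session_id] + [message]
    return new_id


resumed_id = resume("original", "check session handling")
forked_id = fork("original", "try a different approach")
print(len(sessions[resumed_id]), len(sessions[forked_id]))  # 2 3
```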

For the resume flags, the `/resume` picker, naming, and what happens when the same session is open in two terminals, see [Manage sessions](/docs/en/sessions).

### The context window

Claude's context window holds your conversation history, file contents, command outputs, [CLAUDE.md](/docs/en/memory), [auto memory](/docs/en/memory#auto-memory), loaded skills, and system instructions. As you work, context fills up. Claude compacts automatically, but instructions from early in the conversation can get lost. Put persistent rules in CLAUDE.md, and run `/context` to see what's using space.

For an interactive walkthrough of what loads and when, see [Explore the context window](/docs/en/context-window).

#### Context Claude Code adds on its own

If Claude follows a rule you didn't write, such as adding a `Co-Authored-By` trailer to a commit, the rule may have come from a [system reminder](/docs/en/glossary#system-reminder). As you work, Claude Code adds its own context to the conversation alongside your messages:

* Your CLAUDE.md files
* The instructions of your [output style](/docs/en/output-styles)
* A note that a file Claude edited earlier has since changed on disk
* The commit and pull request attribution lines

To change or remove the attribution lines, set [`attribution`](/docs/en/settings-reference#attribution). To remove Claude Code's built-in commit and pull request instructions, set [`includeGitInstructions`](/docs/en/settings-reference#includegitinstructions) to `false`. For the other switches, see [Turn off the context your agent replaces](/docs/en/agent-sdk/modifying-system-prompts#turn-off-the-context-your-agent-replaces).
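
A sketch of turning off the built-in git instructions without overwriting other settings. It assumes `includeGitInstructions` is a top-level key in `.claude/settings.json`; check the settings reference for the exact placement. The `set_setting` helper is hypothetical, and a temporary directory stands in for your project.

```python
import json
import pathlib
import tempfile


def set_setting(path, key, value):
    """Hypothetical helper: update one key and keep the rest of the file."""
    settings = json.loads(path.read_text()) if path.exists() else {}
    settings[key] = value
    path.parent.mkdir(parents=True, exist_ok=True)
    path.write_text(json.dumps(settings, indent=2) + "\n")


# Temporary directory standing in for a project root.
settings_path = pathlib.Path(tempfile.mkdtemp()) / ".claude" / "settings.json"
# Assumption: this is a top-level key in the settings file.
set_setting(settings_path, "includeGitInstructions", False)
print(settings_path.read_text())
```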

#### When context fills up

Claude Code manages context automatically as you approach the [auto-compact window](/docs/en/model-config#context-window-and-auto-compaction). It compacts the conversation into a summary. The summary keeps your requests and key code snippets, but detailed instructions from early in the conversation may be lost. Put persistent rules in CLAUDE.md.

To control what's preserved during compaction, add a "Compact Instructions" section to CLAUDE.md or run `/compact` with a focus (like `/compact focus on the API changes`).
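
One way such a section might look, added only if CLAUDE.md doesn't already have one. The heading level, the example rules, and the `add_compact_instructions` helper are assumptions for illustration.

```python
import pathlib
import tempfile

# Assumed heading level and hypothetical example rules.
SECTION = """
## Compact Instructions

- Keep the list of API changes made so far.
- Keep the names of tests that still fail.
"""


def add_compact_instructions(path):
    """Hypothetical helper: append the section once; return True if added."""
    text = path.read_text() if path.exists() else ""
    if "Compact Instructions" in text:
        return False
    path.write_text(text + SECTION)
    return True


# Temporary file standing in for a project's CLAUDE.md.
claude_md = pathlib.Path(tempfile.mkdtemp()) / "CLAUDE.md"
claude_md.write_text("# Project notes\n")
added_first = add_compact_instructions(claude_md)
added_again = add_compact_instructions(claude_md)
print(added_first, added_again)  # True False
```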

If a single file or tool output is so large that context refills immediately after each summary, Claude Code stops auto-compacting after a few attempts and shows an error instead of looping. See [Auto-compaction stops with a thrashing error](/docs/en/troubleshooting#auto-compaction-stops-with-a-thrashing-error) for recovery steps.
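
A guard like this can be modeled as a counter of back-to-back compactions. The sketch below is not Claude Code's logic: the token sizes, the limit of three attempts, and the names `simulate` and `ThrashingError` are all hypothetical.

```python
class ThrashingError(RuntimeError):
    """Hypothetical error: compaction no longer frees usable space."""


def simulate(output_sizes, limit=100, summary_size=10, max_attempts=3):
    """Track context use across tool outputs (all sizes are made-up units)."""
    used, consecutive = 0, 0
    for size in output_sizes:
        used += size
        if used <= limit:
            consecutive = 0  # this output fit, so reset the counter
            continue
        consecutive += 1
        if consecutive > max_attempts:
            raise ThrashingError("context refilled after every summary")
        used = summary_size  # compact the conversation into a summary
    return used


# Normal outputs: compaction happens now and then and work continues.
normal = simulate([40] * 10)

# Oversized outputs: every summary is refilled at once, so the guard fires.
try:
    simulate([150] * 10)
    thrashed = False
except ThrashingError:
    thrashed = True

print(normal, thrashed)  # 50 True
```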

Run `/context` to see what's using space. MCP tool definitions are deferred by default and loaded on demand via [tool search](/docs/en/mcp#scale-with-mcp-tool-search), so only tool names and server instructions consume context until Claude uses a specific tool.

#### Manage context with skills and subagents

Beyond compaction, you can use other features to control what loads into context.

[Skills](/docs/en/skills) load on demand. Claude sees skill descriptions at session start, but the full content only loads when a skill is used. For skills you invoke manually, set `disable-model-invocation: true` to keep descriptions out of context until you need them. For skills you didn't write, use [`skillOverrides`](/docs/en/skills#override-skill-visibility-from-settings) to do the same from settings.
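
A minimal model of this two-stage loading. The `Skill` class, the helper functions, and the example skills are hypothetical; the boolean field mirrors the `disable-model-invocation` setting.

```python
from dataclasses import dataclass


@dataclass
class Skill:
    """Hypothetical representation of a skill."""
    name: str
    description: str
    body: str
    disable_model_invocation: bool = False


def startup_context(skills):
    # Only descriptions load at session start, and manual-only skills add nothing.
    return [
        f"{s.name}: {s.description}"
        for s in skills
        if not s.disable_model_invocation
    ]


def use_skill(skills, name):
    # The full content loads only when the skill is used.
    return next(s.body for s in skills if s.name == name)


# Hypothetical skills.
skills = [
    Skill("review", "Review a diff", "Full review checklist"),
    Skill("deploy", "Ship to staging", "Full deploy steps", True),
]
context = startup_context(skills)
context.append(use_skill(skills, "deploy"))
print(context)
```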

[Subagents](/docs/en/sub-agents) work in their own context window. A subagent starts fresh unless it's a [fork](/docs/en/sub-agents#fork-the-current-conversation), which starts with a copy of your conversation so far. Either way, the subagent's tool calls stay out of your context, and Claude gets back a summary when the subagent finishes.
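
The effect on your context can be sketched with plain lists. `run_subagent`, the fake tool outputs, and the summary format are hypothetical.

```python
def run_subagent(parent_context, task, fork=False):
    """Hypothetical model of a subagent; returns the subagent's own context."""
    # A fork starts from a copy of the conversation; otherwise start fresh.
    own_context = list(parent_context) if fork else []
    own_context.append(task)
    # Tool calls accumulate only in the subagent's context.
    own_context.extend(f"tool output {i}" for i in range(3))
    # Only a summary comes back to the parent.
    parent_context.append(f"summary: {task}")
    return own_context


main = ["fix the login bug"]
fresh = run_subagent(main, "find auth files")
forked = run_subagent(main, "review the fix", fork=True)
print(len(main), len(fresh), len(forked))  # 3 4 6
```

In both cases the main context grows by one entry, however many tool calls the subagent made.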

See [context costs](/docs/en/features-overview#understand-context-costs) for what each feature costs, and [reduce token usage](/docs/en/costs#reduce-token-usage) for tips on managing context.

## Stay safe with checkpoints and permissions

Claude Code has two safety mechanisms: checkpoints let you undo file changes, and permissions control what Claude can do without asking.

### Undo changes with checkpoints

Claude Code snapshots the files Claude edits so you can restore them. If something goes wrong, press `Esc` twice to rewind to a previous state, or ask Claude to undo. For what checkpoints don't cover, see [checkpoint limitations](/docs/en/checkpointing#limitations).

Checkpoints are separate from git and remain available when you resume a conversation. They only cover file changes, and a restore [skips symlinked and hard-linked files](/docs/en/checkpointing#symlinked-and-hard-linked-paths-not-restored). Actions that affect remote systems (databases, APIs, deployments) can't be checkpointed. You control those with your permission mode and permission rules.
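
A minimal sketch of a file-only snapshot whose restore skips linked files. The `snapshot` and `restore` helpers, the link detection, and the file names are assumptions rather than Claude Code's implementation, and the demo assumes a system that allows creating symlinks.

```python
import pathlib
import tempfile


def snapshot(paths):
    """Hypothetical helper: record file contents before an edit."""
    return {path: path.read_bytes() for path in paths}


def restore(saved):
    """Hypothetical helper: write contents back; return the skipped paths."""
    skipped = []
    for path, data in saved.items():
        # Assumed check: a link count above 1 means the file is hard-linked.
        hard_linked = path.exists() and path.stat().st_nlink > 1
        if path.is_symlink() or hard_linked:
            skipped.append(path.name)
            continue
        path.write_bytes(data)
    return skipped


# Hypothetical files: one regular file and one symlink.
root = pathlib.Path(tempfile.mkdtemp())
plain, target, link = root / "plain.txt", root / "target.txt", root / "link.txt"
plain.write_text("old")
target.write_text("old")
link.symlink_to(target)

saved = snapshot([plain, link])
plain.write_text("new")
link.write_text("new")  # writes through the link to target.txt

skipped = restore(saved)
print(plain.read_text(), target.read_text(), skipped)  # old new ['link.txt']
```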

### Control what Claude can do

Choose a [permission mode](/docs/en/permission-modes#switch-permission-modes) to set what Claude can do without asking you:

* **Auto**: a classifier reviews most actions in the background and blocks the risky ones instead of asking you. With Claude Code v2.1.283 or later, it's the [built-in starting permission mode](/docs/en/permission-modes#which-mode-a-session-starts-in) for interactive terminal and VS Code sessions. On earlier versions, it's the built-in starting permission mode only on Pro, Max, Ultra, and Team plans.
* **Manual**: Claude asks before file edits and shell commands.
* **Accept edits**: Claude edits files and runs common filesystem commands like `mkdir` without asking. Outside a cloud session, it still asks before other commands that aren't read-only.
* **Plan**: Claude explores and proposes a plan before starting the work.
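
The four modes can be compared as a simplified decision function. This sketch assumes a local session with no permission rules configured. The `decide` function, the mode and action labels, and the `looks_risky` flag (a stand-in for the classifier's verdict) are hypothetical, and real behavior has more cases.

```python
def decide(mode, action, looks_risky=False):
    """Hypothetical, simplified model of the permission modes.

    action is one of: "edit", "fs_command", "read_only_command", "other_command".
    """
    if mode == "auto":
        # The classifier blocks risky actions instead of asking you.
        return "block" if looks_risky else "allow"
    if mode == "manual":
        return "ask"
    if mode == "accept_edits":
        # Local session: only commands that are neither filesystem
        # commands nor read-only still prompt.
        return "ask" if action == "other_command" else "allow"
    if mode == "plan":
        # Edits wait for the plan; commands run when the auto mode
        # classifier reviews and approves them.
        if action == "edit":
            return "plan first"
        return "block" if looks_risky else "allow"
    raise ValueError(f"unknown mode: {mode}")


modes = ["auto", "manual", "accept_edits", "plan"]
edit_outcomes = {mode: decide(mode, "edit") for mode in modes}
print(edit_outcomes)
```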

You can also allow specific commands in `.claude/settings.json` so Claude doesn't ask each time. This is useful for trusted commands like `npm test` or `git status`. Settings can be scoped from organization-wide policies down to personal preferences. See [Permissions](/docs/en/permissions) for details.
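
A sketch of adding those two commands to an allow list. The `permissions.allow` layout and the `Bash(...)` rule syntax are assumptions here, so confirm them against the Permissions page; `allow_commands` is a hypothetical helper.

```python
import json


def allow_commands(settings, commands):
    """Hypothetical helper: add allow rules without creating duplicates."""
    # Assumption: rules live in a list at settings["permissions"]["allow"].
    rules = settings.setdefault("permissions", {}).setdefault("allow", [])
    for command in commands:
        rule = f"Bash({command})"  # assumed rule syntax
        if rule not in rules:
            rules.append(rule)
    return settings


settings = allow_commands({}, ["npm test", "git status"])
# The printed JSON is what would go in .claude/settings.json.
print(json.dumps(settings, indent=2))
```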

***

## Work effectively with Claude Code

These tips help you get better results from Claude Code. For more on specific prompts, verification, and the rules worth enforcing rather than prompting for, see [Best practices](/docs/en/best-practices).

### Ask Claude Code for help

Claude Code can teach you how to use it. Ask questions like "how do I set up hooks?" or "what's the best way to structure my CLAUDE.md?" and Claude will explain.

Built-in commands also guide you through setup:

* `/init` generates a starter CLAUDE.md for your project
* `/doctor` runs a setup checkup that diagnoses installation and configuration issues and can fix them

### It's a conversation

Claude Code is conversational, so start with what you want, then refine:

```text theme={null}
Fix the login bug
```

\[Claude investigates, tries something]

```text theme={null}
That's not quite right. The issue is in the session handling.
```

\[Claude adjusts approach]

When the first attempt isn't right, you don't start over. You iterate.

#### Interrupt and steer

You can redirect Claude at any point without starting over. Do either of these:

* **Press `Esc`** to stop Claude immediately. The running tool call is canceled and Claude waits for your next instruction. If you have messages queued, Claude Code [sends them next](/docs/en/interactive-mode#queue-messages-while-claude-works).
* **Type a correction and press `Enter`** without stopping Claude. The message shows as queued in the conversation. If Claude is running tool calls, it reads the message as soon as those calls finish, within the same turn, and adjusts before its next step. [Queue messages while Claude works](/docs/en/interactive-mode#queue-messages-while-claude-works) covers when other queued entries are sent.
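
The two options differ in what happens to the tool call that is running. A simplified sketch, where `run_turn`, the step names, and the input format are hypothetical, and the case of pressing `Esc` with messages already queued is left out:

```python
from collections import deque


def run_turn(steps, inputs):
    """Hypothetical model: inputs maps a step index to (key, text)."""
    log, queue = [], deque()
    for index, step in enumerate(steps):
        key, text = inputs.get(index, (None, None))
        if key == "esc":
            # Esc cancels the running call and ends the turn.
            log.append(f"canceled {step}")
            break
        if key == "enter":
            queue.append(text)  # the running call is not interrupted
        log.append(f"finished {step}")
        # Queued messages are read before the next step starts.
        while queue:
            log.append(f"read '{queue.popleft()}'")
    return log


steps = ["search", "edit", "test"]
stopped = run_turn(steps, {1: ("esc", None)})
steered = run_turn(steps, {0: ("enter", "check session handling")})
print(stopped)
print(steered)
```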

### Delegate, don't dictate

Think of delegating to a capable colleague. Give context and direction, then trust Claude to figure out the details:

```text theme={null}
The checkout flow is broken for users with expired cards.
The relevant code is in src/payments/. Can you investigate and fix it?
```

You don't need to specify which files to read or what commands to run. Claude figures that out.

## What's next

* [Extend with features](/docs/en/features-overview): Add skills and MCP connections
* [Common workflows](/docs/en/common-workflows): Step-by-step guides for typical tasks