# JetBrains IDEs
Source: https://code.claude.com/docs/en/jetbrains

Use Claude Code with JetBrains IDEs including IntelliJ, PyCharm, WebStorm, and more

Claude Code integrates with JetBrains IDEs through a dedicated plugin that adds features such as interactive diff viewing and selection context sharing.

## Supported IDEs

The Claude Code plugin works with most JetBrains IDEs, including:

* IntelliJ IDEA
* PyCharm
* Android Studio
* WebStorm
* PhpStorm
* GoLand

## Features

* **Quick launch**: use `Cmd+Esc` (Mac) or `Ctrl+Esc` (Windows/Linux) to open Claude Code directly from your editor, or click the Claude Code button in the UI
* **Diff viewing**: Claude Code opens code changes in the IDE diff viewer instead of the terminal; change this with the **Diff tool** setting in `/config`
* **Selection context**: the current selection or tab in the IDE is automatically shared with Claude Code. To exclude a file with a `Read` deny rule, see [The built-in IDE MCP server](#the-built-in-ide-mcp-server)
* **File reference shortcuts**: use `Cmd+Option+K` (Mac) or `Alt+Ctrl+K` (Windows/Linux) to insert file references such as `@src/auth.ts#L1-99`
* **Diagnostic sharing**: Claude reads the IDE's inspection diagnostics, such as lint and syntax errors, by calling the [`getDiagnostics` tool](#the-built-in-ide-mcp-server); Claude Code doesn't request diagnostics from the plugin on its own after edits

## Installation

The plugin runs the `claude` command in your IDE's integrated terminal and connects to it. It does not bundle its own copy of the CLI, so install both pieces:

**1. Install the Claude Code CLI**

Follow the [quickstart](/docs/en/quickstart) to install the CLI if you haven't already. The plugin shows a "Cannot launch Claude Code" notification when `claude` isn't on your PATH.

**2. Install the JetBrains plugin**

Install the [Claude Code plugin](https://plugins.jetbrains.com/plugin/27310-claude-code-beta-) from the JetBrains Marketplace and restart your IDE.

> [!NOTE]
>
> The JetBrains Marketplace is third-party software, which Anthropic doesn't endorse, maintain, or audit. Anthropic submits the Claude Code plugin for publication to the JetBrains Marketplace.

If `claude` is installed somewhere your IDE can't find, set the full path in the plugin's [Claude command setting](#general-settings).
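
To find that full path, you can ask a shell where `claude` already works. This is a minimal sketch for macOS or Linux; `resolve_command` is a hypothetical helper name, not part of Claude Code.

```bash
# Hypothetical helper: print the absolute path of a command found on PATH.
resolve_command() {
  local resolved
  resolved=$(command -v "$1") || { echo "$1 is not on PATH" >&2; return 1; }
  case "$resolved" in
    /*) printf '%s\n' "$resolved" ;;
    # Aliases, functions, and builtins have no path you can paste into the IDE.
    *) echo "$1 is not a file on disk: $resolved" >&2; return 1 ;;
  esac
}

# Usage: resolve_command claude
```

Paste the printed path into the **Claude command** field.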

Claude Code works with any paid Claude subscription (Pro, Max, Ultra, Team, or Enterprise) or a Claude Console account, and no API key is required. You'll be prompted to [log in](/docs/en/authentication#log-in-to-claude-code) the first time you run `claude`.

## Usage

### Run Claude Code from your IDE

Run `claude` from your IDE's integrated terminal to activate all integration features.

### Connect from an external terminal

To connect Claude Code to your JetBrains IDE from an external terminal, run `claude` in your IDE project's directory:

```bash
claude
```

Then run `/ide` and select your IDE:

```text
/ide
```

When the connection succeeds, Claude Code confirms with a message like `Connected to IntelliJ IDEA.`
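
If your external terminal is in a subdirectory, you can walk up to the project directory before launching `claude`. This sketch assumes the project root is the nearest directory that contains JetBrains' `.idea` folder; `find_ide_root` is a hypothetical helper name.

```bash
# Hypothetical helper: print the nearest ancestor of $1 that contains .idea.
# Assumption: that directory is the project root the IDE has open.
find_ide_root() {
  local dir
  dir=$(cd "$1" && pwd) || return 1
  while [ "$dir" != "/" ]; do
    if [ -d "$dir/.idea" ]; then
      printf '%s\n' "$dir"
      return 0
    fi
    dir=$(dirname "$dir")
  done
  return 1  # Reached / without finding .idea
}

# Usage: root=$(find_ide_root "$PWD") && cd "$root" && claude
```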

## Configuration

### Claude Code settings

Configure IDE integration through Claude Code's settings:

1. Run `claude`
2. Enter the `/config` command
3. Set **Diff tool** to `auto` to show diffs in the IDE, or `terminal` to keep them in the terminal

The **Diff tool** entry appears in `/config` only when Claude Code is connected to the IDE, so run `claude` from the JetBrains terminal or run [`/ide`](/docs/en/commands) first from an external terminal. See [`diffTool`](/docs/en/settings-reference#difftool) for the underlying setting.

### Plugin settings

Configure the Claude Code plugin by going to **Settings → Tools → Claude Code \[Beta]**:

#### General settings

* **Claude command**: specify a custom command to run Claude, for example `claude`, `/usr/local/bin/claude`, or `npx @anthropic-ai/claude-code`
* **Suppress notification for when Claude Command is not found**: skip notifications about not finding the Claude command
* **Enable using Option+Enter for multi-line prompts**: macOS only. If the Option key is captured unexpectedly, turn off this setting and clear the **Use Option as Meta key** checkbox in **Settings → Tools → Terminal**. Requires a terminal restart.
* **Enable automatic updates**: automatically check for and install plugin updates, applied on restart

> [!TIP]
>
> For WSL users: set `wsl -d Ubuntu -- bash -lic "claude"` as your Claude command (replace `Ubuntu` with your WSL distribution name).
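
If you aren't sure of the distribution name, you can print the command from inside your WSL shell. This sketch assumes WSL exposes the name in the `WSL_DISTRO_NAME` environment variable and falls back to `Ubuntu` otherwise; `wsl_claude_command` is a hypothetical helper name.

```bash
# Hypothetical helper: build the Claude command value for a WSL distribution.
wsl_claude_command() {
  printf 'wsl -d %s -- bash -lic "claude"\n' "$1"
}

# Assumption: WSL sets WSL_DISTRO_NAME; fall back to Ubuntu when it is unset.
wsl_claude_command "${WSL_DISTRO_NAME:-Ubuntu}"
```

The `-l` and `-i` flags start an interactive login shell, so Bash reads the startup files that typically add `claude` to your PATH.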

#### ESC key configuration

If the ESC key doesn't interrupt Claude Code operations in JetBrains terminals:

1. Go to **Settings → Tools → Terminal**
2. Either:
   * Uncheck "Move focus to the editor with Escape", or
   * Click "Configure terminal keybindings" and delete the "Switch focus to Editor" shortcut
3. Apply the changes

The ESC key can then interrupt Claude Code operations.

## Special configurations

### Remote development

> [!WARNING]
>
> When using JetBrains Remote Development, you must install the plugin on the remote host via **Settings → Plugin (Host)**, not on your local client machine.

### WSL configuration

If you're using Claude Code on WSL2 with a JetBrains IDE and see "No available IDEs detected", the cause is usually WSL2's NAT networking or Windows Firewall blocking the connection between WSL2 and the IDE running on the Windows host. WSL1 uses the host's network directly and isn't affected.

#### Allow WSL2 traffic through Windows Firewall

This is the recommended fix because it keeps your existing WSL2 networking mode.

**1. Find your WSL2 IP address**

From inside your WSL shell, run:

```bash
hostname -I
```

Note your subnet: take the first two segments of the address and follow them with `.0.0/16`. For example, if the address is `172.21.123.45`, your subnet is `172.21.0.0/16`.
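
The same rule can be scripted. This sketch assumes the first address that `hostname -I` prints is the WSL2 IPv4 address; `subnet_16` is a hypothetical helper name.

```bash
# Hypothetical helper: keep the first two segments and append .0.0/16.
# Assumption: the first whitespace-separated address is the WSL2 IPv4 address.
subnet_16() {
  printf '%s\n' "$1" | awk '{ split($1, seg, "."); print seg[1] "." seg[2] ".0.0/16" }'
}

subnet_16 "172.21.123.45"  # prints 172.21.0.0/16

# Usage inside WSL: subnet_16 "$(hostname -I)"
```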

**2. Create a firewall rule**

Open PowerShell as Administrator and run the following, adjusting the IP range to match your subnet:

```powershell
New-NetFirewallRule -DisplayName "Allow WSL2 Internal Traffic" -Direction Inbound -Protocol TCP -Action Allow -RemoteAddress 172.21.0.0/16 -LocalAddress 172.21.0.0/16
```

**3. Restart your IDE and Claude Code**

Close and reopen both so the new rule takes effect.

#### Switch WSL2 to mirrored networking

Mirrored networking requires Windows 11 22H2 or later. If you're on Windows 10, use the firewall rule above instead.

Add this to `.wslconfig` in your Windows user directory:

```ini
[wsl2]
networkingMode=mirrored
```

Then restart WSL with `wsl --shutdown` from PowerShell.
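
To confirm the setting landed in the `[wsl2]` section, you can read it back from your WSL shell. This sketch assumes your Windows drive is mounted at `/mnt/c`; the `networking_mode` helper and the user name `alice` are hypothetical. It checks only the file, not the mode WSL is currently running in.

```bash
# Hypothetical helper: print networkingMode from the [wsl2] section of a file.
networking_mode() {
  # Strip Windows carriage returns, then track which section each line is in.
  tr -d '\r' < "$1" | awk -F= '
    { gsub(/[ \t]/, "") }
    /^\[/ { in_wsl2 = ($0 == "[wsl2]"); next }
    in_wsl2 && $1 == "networkingMode" { print $2 }
  '
}

# Usage (alice is a placeholder user name; assumes C: is mounted at /mnt/c):
#   networking_mode /mnt/c/Users/alice/.wslconfig
```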

## Troubleshooting

### Plugin not working

If the plugin is installed but Claude Code features don't appear in your IDE:

* Ensure you're running Claude Code from the project root directory
* Check that the JetBrains plugin is enabled in the IDE settings
* Completely restart the IDE (you may need to do this multiple times)
* For Remote Development, ensure the plugin is installed on the remote host

### IDE not detected

If the `/ide` command shows "No available IDEs detected":

* Verify the plugin is installed and enabled
* Restart the IDE completely
* If you expected an automatic connection without running `/ide`, check that you launched `claude` from the IDE's integrated terminal
* For WSL users, see [WSL configuration](#wsl-configuration) above

### Command not found

If clicking the Claude icon shows "command not found":

1. Verify Claude Code is installed by running `claude --version` in a terminal
2. Set the full path to `claude` in the plugin's [Claude command setting](#general-settings)
3. For WSL users, use the WSL command format shown in [General settings](#general-settings)

## Security considerations

When Claude Code runs in a JetBrains IDE in [`acceptEdits` permission mode](/docs/en/permission-modes#auto-approve-file-edits-with-acceptedits-mode), it may be able to modify IDE configuration files that your IDE executes automatically. This may increase the risk of `acceptEdits` mode, because commands run this way can bypass Claude Code's permission prompts for Bash execution.

When running in JetBrains IDEs, consider:

* Using Manual mode for edits, because `acceptEdits` and auto mode both approve most edits inside your working directory without asking, except in [protected paths](/docs/en/permission-modes#protected-paths)
* Taking extra care to use Claude only with trusted prompts
* Being aware of which files Claude Code has access to modify
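
One way to stay aware of changes is to list the IDE configuration files modified during a session. This sketch assumes the project's IDE configuration lives in `.idea`; `changed_ide_config` is a hypothetical helper name, and it only reports changes after the fact.

```bash
# Hypothetical helper: list files under $1/.idea modified after marker file $2.
# Assumption: the project's IDE configuration is stored in .idea.
changed_ide_config() {
  find "$1/.idea" -type f -newer "$2"
}

# Usage: create a timestamp marker, run the session, then review the list.
#   marker=$(mktemp)
#   claude
#   changed_ide_config . "$marker"
```

The IDE also writes to `.idea` on its own, so review each listed file rather than treating every entry as suspicious.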

For Claude Code installation or login problems outside the IDE, see [Troubleshoot installation and login](/docs/en/troubleshoot-install).

### The built-in IDE MCP server

When the plugin is active, it runs a local MCP server that the CLI connects to automatically. This is how the CLI opens diffs in the IDE's native diff viewer, reads your current selection for `@`-mentions, and lets Claude read inspection diagnostics.

The server is named `ide` and is hidden from `/mcp` because there's nothing to configure. If your organization uses a [`PreToolUse` hook](/docs/en/hooks#pretooluse) to allowlist MCP tools, though, you'll need to know it exists.

**Selection and open-file context.** While connected, the CLI includes your current editor selection and the path of the active file as context on each prompt you send. The transcript shows a `⧉ Selected N lines from <file>` line when this happens.

If you [queue a message while Claude works](/docs/en/interactive-mode#queue-messages-while-claude-works), the queued message keeps the selection you had when you pressed `Enter`, regardless of what you select afterward.

> [!NOTE]
>
> To exclude a sensitive file such as `.env`, add a [`Read` deny rule](/docs/en/permissions#read-and-edit) for its path. Claude Code applies the rule to the selected text and the open-file notice on a best-effort basis.
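
As a sketch, the following creates a project settings file with such a rule. It assumes project settings live in `.claude/settings.json` and that `Read(./.env)` under `permissions.deny` matches the file; check the permissions page for the path syntax. `write_env_deny_rule` is a hypothetical helper name.

```bash
# Hypothetical helper: create $1/.claude/settings.json with a Read deny rule.
# Assumption: project settings are read from .claude/settings.json.
write_env_deny_rule() {
  local settings="$1/.claude/settings.json"
  # Refuse to overwrite existing settings; merge the rule by hand instead.
  if [ -e "$settings" ]; then
    echo "$settings already exists; add the rule manually" >&2
    return 1
  fi
  mkdir -p "$1/.claude"
  cat > "$settings" <<'EOF'
{
  "permissions": {
    "deny": ["Read(./.env)"]
  }
}
EOF
}

# Usage from the project root: write_env_deny_rule .
```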

**Transport and authentication.** The server listens on an OS-assigned ephemeral port that is not configurable. The transport is unencrypted `ws://`; on loopback, any process that could capture the traffic can also read the token from the lock file, so TLS would not add protection against a local attacker. Each time the IDE starts, it generates a fresh random auth token and writes it to a lock file at `~/.claude/ide/<port>.lock`. To connect, the CLI must present the token in the `X-Claude-Code-Ide-Authorization` header. If `CLAUDE_CONFIG_DIR` is set, the lock file is written to `$CLAUDE_CONFIG_DIR/ide/` instead.
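
Because each lock file is named after its port, you can find the port without opening the file. This is a minimal sketch; `ide_lock_dir` and `ide_ports` are hypothetical helper names, and a listed port may belong to a stale lock file rather than a running IDE.

```bash
# Hypothetical helper: the lock directory, honoring CLAUDE_CONFIG_DIR if set.
ide_lock_dir() {
  printf '%s/ide\n' "${CLAUDE_CONFIG_DIR:-$HOME/.claude}"
}

# Hypothetical helper: print one port per <port>.lock file.
ide_ports() {
  local lock
  for lock in "$(ide_lock_dir)"/*.lock; do
    [ -e "$lock" ] || continue  # The glob matched nothing
    basename "$lock" .lock
  done
}

ide_ports
```

The sketch reads only file names, so the auth token never appears in your terminal output.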

**Tools exposed to the model.** The server hosts several tools, but only one is visible to the model. The rest are internal RPC the CLI uses for its own UI, such as opening diffs and reading selections, and are filtered out before the tool list reaches Claude.

| Tool name (as seen by hooks) | What it does | Read-only |
| - | - | - |
| `mcp__ide__getDiagnostics` | Returns the IDE's inspection diagnostics, the errors and warnings shown in the editor. Each call covers one file: the file Claude specifies, or the file in your active editor if Claude doesn't specify one. | Yes |

The JetBrains plugin does not expose a code-execution tool to the model.
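
If you allowlist MCP tools with a `PreToolUse` hook, include `mcp__ide__getDiagnostics` in the list. This sketch assumes the hook receives JSON with a `tool_name` field on stdin, that exit code 2 blocks the call, and that `jq` is installed; confirm these against the hooks reference. The `check_tool` function and `--hook` argument are hypothetical.

```bash
#!/usr/bin/env bash
# Hypothetical helper: return 0 to let a tool through, 2 to block it.
check_tool() {
  case "$1" in
    mcp__ide__getDiagnostics) return 0 ;;  # Allowlisted IDE tool
    ""|mcp__*)
      # Block other MCP tools, and fail closed if the name couldn't be read.
      echo "Tool not on the MCP allowlist: $1" >&2
      return 2 ;;
    *) return 0 ;;  # Non-MCP tools are not filtered by this hook
  esac
}

# Assumption: the hook input on stdin is JSON with a tool_name field.
if [ "${1:-}" = "--hook" ]; then
  check_tool "$(jq -r '.tool_name // empty')"
  exit $?
fi
```

Register the saved script as the hook command with the `--hook` argument, and add any other MCP tools you allow to the first `case` pattern.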

**Listening interface.** Which network interface the server binds to is controlled by **Accept connections from all network interfaces** under **Settings → Tools → Claude Code \[Beta] → Networking (Advanced)**. With the setting disabled, the server listens on `127.0.0.1` only and is not reachable from other hosts. With it enabled, the port is reachable from your local network. The setting exists for cases where the CLI cannot reach the IDE over loopback, such as WSL2 with default NAT networking or a remote-IDE setup; see [WSL configuration](#wsl-configuration) for that scenario.

> [!WARNING]
>
> The **Accept connections from all network interfaces** setting is on by default on Windows, so the port is reachable from your local network. Session traffic and the auth token travel in cleartext when Claude Code connects over the network.
>
> Turn the setting off and restart the IDE unless Claude Code can't reach it over loopback, as with WSL2's default NAT networking. To turn the setting off on WSL2, switch to [mirrored networking](#switch-wsl2-to-mirrored-networking) first.
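
To check which interface the server is bound to, you can inspect the listening socket for the port in the lock file name. This sketch assumes the IDE runs on Linux with `ss` available; on Windows, `netstat -an` shows similar information. `classify_bind`, `check_port`, and port `51234` are hypothetical.

```bash
# Hypothetical helper: label an address:port as loopback-only or network-reachable.
classify_bind() {
  case "$1" in
    127.0.0.1:*|"[::1]":*|"[::ffff:127.0.0.1]":*) echo loopback ;;
    *) echo network ;;
  esac
}

# Hypothetical helper: print each listening TCP address on port $1 with its label.
# Assumption: ss is available; column 4 of its output is the local address.
check_port() {
  ss -ltnH "sport = :$1" | awk '{ print $4 }' | while read -r addr; do
    printf '%s %s\n' "$addr" "$(classify_bind "$addr")"
  done
}

# Usage (51234 is a placeholder port): check_port 51234
```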