# Set up Claude Code in a monorepo or large codebase
Source: https://code.claude.com/docs/en/large-codebases

Configure Claude Code for monorepos and large single-tree codebases with nested CLAUDE.md files, sparse worktrees, code intelligence, and per-package skills so Claude stays focused on the code you're working in.

A large codebase can be one repository with millions of lines or a monorepo with many packages. Claude Code works at any size, but as the codebase grows, the defaults tuned for smaller projects can fill the context window with instructions and file reads unrelated to the task, costing tokens and degrading Claude's performance.

This guide shows individual developers and engineering teams how to scope Claude to the part of the codebase a task touches. Each section notes whether a setting is personal to your machine or committed to the repository.

## What this guide covers

The [table below](#settings-on-this-page) lists each setting and what it accomplishes. The [file tree after it](#the-example-monorepo) is the example monorepo every code sample on this page refers to.

### Settings on this page

Each setting below is independent. They layer rather than replace each other, so apply whichever fit your repository. [Choose where to start Claude](#choose-where-to-start-claude) determines where your settings files live, so read it first. [Put it together](#put-it-together) shows all of them combined.

| I want to | Use |
| :- | :- |
| Load only the conventions for the code you touch, instead of one root file covering every subsystem | Per-directory [CLAUDE.md files](#layer-claude-md-files-by-directory) |
| Exclude CLAUDE.md files for packages you never work in | [`claudeMdExcludes`](#exclude-irrelevant-claude-md-files) |
| Block Claude from opening build output, generated code, and vendored dependencies | [`Read` deny rules](#block-reads-of-generated-and-vendored-code) in `permissions.deny` |
| Find a symbol's definition or callers through the language server instead of scanning files | A [code intelligence plugin](#reduce-file-reads-with-code-intelligence) |
| Check out only the directories a task needs when Claude creates a worktree | [`worktree.sparsePaths`](#check-out-only-the-directories-you-need) |
| Read and edit a sibling package or another repository from the same session | [`--add-dir`](#grant-access-across-packages-or-repositories) or `additionalDirectories` |
| Give Claude procedures specific to one area that load only when relevant | Per-directory [skills](#add-per-directory-skills) |
| Replace many per-directory CLAUDE.md files with one set of conventions everyone installs | A [plugin](#centralize-conventions-when-layering-stops-scaling) in an internal marketplace |

> [!TIP]
>
> For workflow techniques that keep context small in any repository, see [Best practices for Claude Code](/docs/en/best-practices). One example is [running exploration in a subagent](/docs/en/best-practices#know-what-subagents-cost) so file reads stay out of the main conversation. To roll out a baseline configuration to every developer in your organization, see [Set up Claude Code for your organization](/docs/en/admin-setup).

### The example monorepo

The examples throughout this page refer to a monorepo with three packages. Where an example uses `packages/api/`, substitute your own subsystem directory such as `src/backend/` or `lib/core/`.

```text theme={null}
monorepo/
  CLAUDE.md                     # root instructions
  packages/
    api/
      CLAUDE.md                 # API-specific instructions
      .claude/skills/
      src/
    web/
      CLAUDE.md                 # frontend-specific instructions
      .claude/skills/
      src/
    shared/
      CLAUDE.md                 # shared library instructions
      src/
```

## Choose where to start Claude

Where you launch `claude` determines which files Claude can read and edit without an additional permission grant, which CLAUDE.md files load into context at startup, and which project settings apply.

| Start from | File access | CLAUDE.md loaded at launch | Use when |
| :- | :- | :- | :- |
| Repository root | Every file | Root only; subdirectory files load on demand | Tasks span multiple packages or subsystems |
| A subdirectory | That subtree only, until you grant more | That directory's and its parent directories' files | Work is scoped to one package or subsystem |

Project settings in `.claude/settings.json` aren't inherited from parent directories the way CLAUDE.md files are. For which directory's `.claude/settings.json` a session reads, see [where Claude Code looks for each file](/docs/en/settings#where-claude-code-looks-for-each-file).

Each section below states whether its settings file belongs at the repository root or in the subdirectory you start from, and whether it is committed or kept local.

## Layer CLAUDE.md files by directory

In a large codebase, a single CLAUDE.md at the repository root tends to fail in one of two ways. It either grows to cover every subsystem's conventions, spending context on instructions unrelated to the current task, or stays too generic to be useful. Splitting instructions across per-directory files means Claude loads repository-wide rules plus only the conventions for the code you're working in.

Claude Code loads the [CLAUDE.md](/docs/en/memory) files from your working directory and its parent directories at launch, then loads each subdirectory's file [on demand](/docs/en/memory#how-claude-md-files-load). A root file sets repository-wide rules and each subdirectory adds its own.

A common split is two levels:

* **Root `CLAUDE.md`**: instructions that apply everywhere, such as coding standards and commit conventions
* **Per-subdirectory `CLAUDE.md`**: conventions specific to that area's stack. In a monorepo that's one per package. In a large single tree it's one per subsystem such as `src/db/` or `src/api/`

Commit these files to the repository so teammates inherit them. Each directory's owner typically maintains its file.

To trim a file that is already checked in, run the [`/doctor` checkup](/docs/en/memory#my-claude-md-is-too-large).

The root `CLAUDE.md` holds the rules that apply in every package:

```markdown CLAUDE.md theme={null}
Run package scripts from the package directory, not the monorepo root.
Prefix commit subjects with the package name, for example `api: add rate limiting`.
Never edit files under packages/*/generated/. Run `npm run codegen` in the package instead.
```

Each subdirectory's `CLAUDE.md`, here `packages/api/CLAUDE.md`, adds the conventions specific to that area:

```markdown packages/api/CLAUDE.md theme={null}
Copy `.env.example` to `.env` before running anything. Tests and the dev server fail without it.
Write database queries with the Knex query builder. Never put raw SQL strings in route handlers.
Never edit a migration after it has merged. Add a new migration instead.
```

When you start Claude from `packages/api/`, it loads both `packages/api/CLAUDE.md` and the root `CLAUDE.md`. Claude sees the local instructions alongside the repository-wide rules, with no instructions from `packages/web/` in context. The same holds for any subdirectory in a non-monorepo tree. To confirm which files loaded, run [`/context all`](/docs/en/commands#all-commands) and check the list under **Memory files**.
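
To predict which files a starting directory picks up before you launch, you can walk up the tree yourself. This is a minimal sketch of the parent-directory lookup, not Claude Code's own loader. The `list_claude_md` helper is hypothetical and only checks for files named `CLAUDE.md`:

```bash theme={null}
# Build a scratch copy of part of the example monorepo.
root=$(mktemp -d)
mkdir -p "$root/packages/api" "$root/packages/web"
touch "$root/CLAUDE.md" "$root/packages/api/CLAUDE.md" "$root/packages/web/CLAUDE.md"

# Hypothetical helper: print each CLAUDE.md from a directory up to the filesystem root.
list_claude_md() {
  dir=$(cd "$1" && pwd) || return 1
  while :; do
    if [ -f "$dir/CLAUDE.md" ]; then
      echo "$dir/CLAUDE.md"
    fi
    [ "$dir" = "/" ] && break
    dir=$(dirname "$dir")
  done
}

list_claude_md "$root/packages/api"
```

The walk only moves upward, so the sibling `packages/web/CLAUDE.md` never appears in the list.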

A few ways to keep the files current as the codebase and models change:

* **Review in pull requests**: treat CLAUDE.md edits like any other documentation change so conventions track the code
* **Revisit after major model releases**: instructions that worked around an older model's limitation may become overhead once a newer model handles the case on its own. For example, a rule that forces single-file refactors can be deleted once the limitation is gone
* **Add a Stop hook that proposes updates**: a [`Stop` hook](/docs/en/hooks#stop) receives the path to the session transcript when Claude finishes responding, so a script can review the session and propose CLAUDE.md updates while the gap it exposed is fresh
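
The Stop hook idea could start as small as the sketch below. It assumes the hook input arrives on stdin as JSON with a `transcript_path` field, which you should confirm in the hooks reference. The `propose_updates` helper, the keyword list, and the sample transcript lines are hypothetical and don't reflect the real transcript format:

```bash theme={null}
# Hypothetical helper: read hook input on stdin, write candidate lines to the file in $1.
propose_updates() {
  # Assumption: "transcript_path" is a string with no escaped quotes.
  transcript=$(sed -n 's/.*"transcript_path" *: *"\([^"]*\)".*/\1/p')
  [ -f "$transcript" ] || return 0
  # Assumption: these phrases hint at a convention worth recording.
  # Overwrite rather than append, so repeated runs don't duplicate lines.
  grep -iE 'we always|we never|do not use' "$transcript" > "$1" || true
}

# Try it with a stand-in transcript and simulated hook input.
tmp=$(mktemp -d)
printf '%s\n' '{"text":"We never put raw SQL in handlers"}' '{"text":"thanks"}' > "$tmp/session.jsonl"
printf '{"transcript_path": "%s"}\n' "$tmp/session.jsonl" | propose_updates "$tmp/proposals.txt"
cat "$tmp/proposals.txt"
```

Writing proposals to a separate file keeps a person in the loop: someone reviews the candidates before anything lands in CLAUDE.md.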

For more on how CLAUDE.md files load and interact, see [Memory and project instructions](/docs/en/memory).

### Choose between per-directory CLAUDE.md and path-scoped rules

Per-directory `CLAUDE.md` files and [path-scoped rules](/docs/en/memory#path-specific-rules) under `.claude/rules/` both let you target instructions to part of the tree. They differ in where the file lives and when it loads.

| Approach | File location | Loads when | Use when |
| :- | :- | :- | :- |
| Per-directory `CLAUDE.md` | Inside the directory, alongside its code | At launch when started from that directory, or on demand | Directory owners maintain their own conventions; instructions are versioned with the code |
| Path-scoped rule in `.claude/rules/` | Central `.claude/` at the repo root | [On demand](/docs/en/memory#path-specific-rules), such as when Claude uses the Read, Write, or Edit tool on a file matching the rule's `paths:` glob | You want all conventions in one place, or the same rule applies to many scattered paths |

For a comparison that also covers skills, see [Compare similar features](/docs/en/features-overview#compare-similar-features).
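
As a sketch of the path-scoped approach, the commands below move the migration rule into a central file. The `migrations.md` file name and the `packages/*/migrations/` layout are assumptions, and the list form of `paths:` is worth checking against the path-scoped rules page:

```bash theme={null}
# Run from the repository root.
mkdir -p .claude/rules

# Hypothetical rule file; the glob assumes each package keeps a migrations/ directory.
cat > .claude/rules/migrations.md <<'EOF'
---
paths:
  - "packages/*/migrations/**"
---

Never edit a migration after it has merged. Add a new migration instead.
EOF
```

One file now covers migrations in every package, instead of repeating the rule in each package's `CLAUDE.md`.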

### Exclude irrelevant CLAUDE.md files

When you start Claude from the repository root, each subdirectory's CLAUDE.md can [load on demand](/docs/en/memory#how-claude-md-files-load) during the session. The `claudeMdExcludes` setting skips specific files by path or glob pattern so they never load.

Use this for directories you never work in, such as other teams' packages, legacy code, or vendored subtrees. The exclusion list is static, not a per-task switch. To focus on one package today and another tomorrow, [start Claude from that package's directory](#choose-where-to-start-claude) instead of editing exclusions.

If you want these exclusions only for yourself, put the setting in `.claude/settings.local.json`. Claude Code adds that file to your global gitignore when it saves a setting there, but if you create the file by hand, add it to your gitignore yourself.

Patterns use glob syntax matched against absolute file paths, so start relative-style patterns with `**/` to match anywhere in the tree. The example below excludes a package owned by another team:

```json .claude/settings.local.json theme={null}
{
  "claudeMdExcludes": [
    "**/packages/web/**"
  ]
}
```

This skips every CLAUDE.md and rules file under that package. The root CLAUDE.md and the packages you do work in still load normally.
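
One way to keep the hand-written file out of version control is shown below. This sketch assumes you're happy using the repository's `.gitignore`; point `ignore_file` at your global ignore file if you prefer:

```bash theme={null}
# Assumption: the repository's .gitignore is the right place for this entry.
ignore_file=".gitignore"
pattern='**/.claude/settings.local.json'

touch "$ignore_file"

# Add a final newline if the file lacks one, so the entry lands on its own line.
if [ -n "$(tail -c 1 "$ignore_file")" ]; then
  echo >> "$ignore_file"
fi

# Append the entry only if the exact line isn't already present.
grep -qxF "$pattern" "$ignore_file" || printf '%s\n' "$pattern" >> "$ignore_file"
```

The leading `**/` covers local settings files in package directories as well as at the root.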

These patterns cover other common cases:

* `"**/packages/*/CLAUDE.md"`: excludes every package's CLAUDE.md while keeping the root
* `"**/packages/legacy-*/**"`: excludes every package whose name matches the glob, including rules
* `"/home/user/monorepo/legacy/CLAUDE.md"`: excludes one specific file by absolute path
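
Before you add a pattern, you can roughly preview what it would skip with `find`. This is an approximation rather than Claude Code's matcher: in `find -path`, a single `*` also matches `/`, so it behaves like `**`. The `preview_excludes` helper and the `style.md` rule are hypothetical:

```bash theme={null}
# Build a scratch tree with two packages and one hypothetical rules file.
root=$(mktemp -d)
mkdir -p "$root/packages/api" "$root/packages/web/.claude/rules"
touch "$root/CLAUDE.md" "$root/packages/api/CLAUDE.md" \
  "$root/packages/web/CLAUDE.md" "$root/packages/web/.claude/rules/style.md"

# Hypothetical helper: list CLAUDE.md and rules files whose path matches $2.
preview_excludes() {
  find "$1" -path "$2" \( -name CLAUDE.md -o -path '*/.claude/rules/*.md' \) | sort
}

# Rough stand-in for "**/packages/web/**".
preview_excludes "$root" '*/packages/web/*'
```

Because `*` crosses directories here, a pattern like `**/packages/*/CLAUDE.md` may match more files in this preview than it excludes in practice.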

You can set `claudeMdExcludes` at any [settings scope](/docs/en/settings#where-settings-live): user, project, local, or managed. Arrays merge across scopes, so a team can set project-level defaults while individuals add their own exclusions locally. If your organization deploys a [managed CLAUDE.md file](/docs/en/memory#deploy-organization-wide-claude-md), it still loads even when a pattern matches it, whichever scope sets the pattern.

For the full exclusion documentation, see [Exclude specific CLAUDE.md files](/docs/en/memory#exclude-specific-claude-md-files).

## Reduce what Claude reads

Instructions are only part of what ends up in Claude's context. File reads are another cost that grows with the codebase. The settings below block reads of irrelevant paths and replace exhaustive file scans with language-server lookups.

### Block reads of generated and vendored code

Claude's content searches respect `.gitignore` by default, so paths already listed there, such as `node_modules/`, `dist/`, and `build/`, stay out of search results.

For paths that are checked in, such as a vendored SDK or committed generated code, add `Read` deny rules in `permissions.deny` to block Claude from opening those files.
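
To see which checked-in paths might deserve a rule, you can filter the list of tracked files. In this sketch, the `find_candidates` helper and the sample paths are hypothetical, and the directory names are assumptions to adjust for your repository:

```bash theme={null}
# Hypothetical helper: keep paths that look like build output, vendored code, or generated files.
# Assumption: such files live under dist/, build/, or vendor/, or contain ".generated." in the name.
find_candidates() {
  grep -E '(^|/)(dist|build|vendor)/|\.generated\.' || true
}

# Sample input standing in for the output of `git ls-files`.
printf '%s\n' \
  packages/api/src/index.ts \
  packages/api/vendor/sdk/client.ts \
  packages/web/src/schema.generated.ts | find_candidates
```

In a real checkout, run `git ls-files | find_candidates`. That command lists only tracked files, so untracked build output that `.gitignore` already handles doesn't clutter the results.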

The deny rules can cover everyone working in the repository, only you, or every session on the machine, depending on which settings file you put them in:

* **Everyone working in the repository**: commit the rules to `.claude/settings.json`, at the repository root if you start Claude there, or in each package's `.claude/` if you start from subdirectories. Like other project settings on this page, that file isn't inherited from parent directories.
* **Yourself only**: use `.claude/settings.local.json` at the repository root. It loads in every CLI session inside the repository regardless of starting directory, except in the cases where Claude Code [doesn't use the repository root](/docs/en/settings#where-claude-code-looks-for-each-file), such as on Windows.

  Relative patterns like the example's `Read(./**/vendor/**/*)` still [anchor at the session's current working directory](/docs/en/permissions#read-and-edit) rather than the repository root. If you start sessions from subdirectories, write the rules in this file as `//`-absolute paths, such as `Read(//absolute/path/to/repo/**/vendor/**/*)`.
* **Everyone, enforced in every session**: set the rules in [managed settings](/docs/en/managed-settings), which user and project settings cannot override.
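
For the personal file, you can generate the `//`-absolute form instead of typing the path. This sketch assumes a POSIX-style path that starts with `/`, and the `abs_rule` helper is hypothetical:

```bash theme={null}
# Use the repository root when inside a git checkout, otherwise the current directory.
root=$(git rev-parse --show-toplevel 2>/dev/null || pwd)

# Hypothetical helper: one extra slash before an absolute path yields the // prefix.
abs_rule() {
  printf 'Read(/%s/%s)\n' "$1" "$2"
}

# Quote the patterns so the shell doesn't expand them.
for pattern in '**/vendor/**/*' '**/dist/**/*'; do
  abs_rule "$root" "$pattern"
done
```

Paste each printed line into the `permissions.deny` array as a JSON string. The paths are specific to your machine, which is why they belong in the local file rather than the committed one.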

The example below blocks build artifacts, generated files, and vendored code. Its directory patterns end with `/**/*` rather than `/**` so that each rule covers everything inside the directory but not the directory itself. Claude can then still list those directories or change into them, for example with `ls dist` or `cd build`.

```json .claude/settings.json theme={null}
{
  "permissions": {
    "deny": [
      "Read(./**/dist/**/*)",
      "Read(./**/build/**/*)",
      "Read(./**/*.generated.*)",
      "Read(./**/vendor/**/*)"
    ]
  }
}
```

Deny rules cover Claude's built-in file tools. In Bash, they [can cover](/docs/en/permissions#what-read-and-edit-rules-cover) two cases: a denied path passed as an argument to a file command Claude Code recognizes, such as `cat` or `head`, and a denied path used as the target of a [redirection](/docs/en/permissions#redirections) such as `< file`.

Claude Code also makes a best-effort attempt to exclude denied paths from the results of the built-in Grep and Glob tools. A Bash search such as `grep -r` or `find` over a directory that contains denied files still includes them in its output. For the full pattern syntax, see [Read and Edit permission rules](/docs/en/permissions#read-and-edit).

### Reduce file reads with code intelligence

In a large codebase, finding where a symbol is defined or used can cost many file reads and grep calls. [Code intelligence plugins](/docs/en/plugins/code-intelligence) connect Claude to a language server so it can jump to definitions, find references, and surface type errors directly instead of scanning the tree.

The official marketplace has plugins for TypeScript, Python, Go, Rust, and other common languages. In the VS Code extension or the desktop app, install one by following [Install a plugin](/docs/en/plugins/install#install-a-plugin). In a terminal, start Claude Code by running `claude`, then enter this at its prompt to install the TypeScript plugin:

```shell theme={null}
/plugin install typescript-lsp@claude-plugins-official
```

To fix an install error, search for its message in [Troubleshoot plugins](/docs/en/plugins/troubleshooting).

To turn a plugin on for everyone in the repository, add it to the [`enabledPlugins` project setting](/docs/en/settings-reference#enabledplugins). Each person still [installs it](/docs/en/plugins/loading#enabled-in-project-settings-but-not-installed).
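
A minimal sketch for the TypeScript plugin follows. It assumes `enabledPlugins` maps `plugin@marketplace` names to `true`, so check the settings reference for the exact shape:

```bash theme={null}
settings=.claude/settings.json
mkdir -p .claude

if [ -e "$settings" ]; then
  # Don't overwrite existing keys such as permissions.deny.
  echo "$settings exists: add the enabledPlugins key by hand" >&2
else
  # Assumption: each key is plugin@marketplace and true turns it on.
  cat > "$settings" <<'EOF'
{
  "enabledPlugins": {
    "typescript-lsp@claude-plugins-official": true
  }
}
EOF
fi
```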

Code intelligence plugins require the language's language server binary on each developer's machine. See [which binary each language requires](/docs/en/plugins/code-intelligence). Installing from the official marketplace requires network access to GitHub, where the marketplace is hosted. On a restricted network, [add the marketplace from an internal Git host or local path](/docs/en/plugins/install#add-a-marketplace) instead.
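
A quick check can tell each developer whether the binary is on their `PATH`. The `check_binary` helper is hypothetical, and `typescript-language-server` is an assumed binary name to confirm against the linked page:

```bash theme={null}
# Hypothetical helper: report whether a command is available on PATH.
check_binary() {
  if command -v "$1" >/dev/null 2>&1; then
    echo "found: $1"
  else
    echo "missing: $1"
  fi
}

# Assumption: the TypeScript plugin expects this binary name.
check_binary typescript-language-server
```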

Code intelligence pairs well with `claudeMdExcludes` and the `Read` deny rules above. Those settings keep irrelevant content out of context, and code intelligence keeps Claude from reading through what remains to locate a definition.

## Scope worktrees and file access

These settings control what's on disk in worktrees and which directories Claude can read and write beyond your starting point.

### Check out only the directories you need

The `--worktree` flag starts a session in a new git worktree so changes stay isolated from your main checkout. By default, the worktree contains the entire repository. In a large repository, the `worktree.sparsePaths` setting uses git sparse-checkout to write only the listed directories plus root-level files to disk, so worktrees start faster and use less space.

If everyone working in this directory needs the same paths, commit the setting to `.claude/settings.json`. To add paths for yourself, use `.claude/settings.local.json`: the lists merge across scopes, so a local file can add paths to the committed list but not remove them.

The JSON examples on this page show one setting at a time. If your `.claude/settings.json` already contains other keys, such as the `permissions.deny` rules above, add the `worktree` key alongside them rather than replacing the file. [Put it together](#put-it-together) shows the combined result.

The example below shows the committed file:

```json .claude/settings.json theme={null}
{
  "worktree": {
    "sparsePaths": [
      ".claude",
      "packages/api",
      "packages/shared"
    ]
  }
}
```

When Claude creates a worktree, it checks out `.claude/`, `packages/api/`, and `packages/shared/` instead of the full tree. Paths in `sparsePaths` are relative to the repository root.

Sparse paths are particularly useful for [subagent worktree isolation](/docs/en/worktrees#isolate-subagents-with-worktrees). Subagents are parallel Claude instances spawned for subtasks, and each one that runs in a worktree gets a lightweight checkout instead of the full tree. All worktrees in a session share the same `sparsePaths`, so if one subagent needs `packages/api/` and another needs `packages/web/`, list both.

List directories in `sparsePaths`, not individual files. Root-level files like `package.json`, `tsconfig.base.json`, and lock files are always checked out alongside the directories you list. Root-level directories are not, so include `.claude` in the list if you want the repository root's `.claude/settings.json` or `.claude/rules/` available inside the worktree. For project skills, agents, and commands, see [What worktrees share with the main checkout](/docs/en/worktrees#what-worktrees-share-with-the-main-checkout).
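
To see what a sparse worktree looks like on disk, you can build one with plain git in a scratch repository. This sketch uses cone-mode sparse-checkout (git 2.35 or later for `set --cone`) as a stand-in, and it may not match the exact commands Claude Code runs. The file, branch, and author names are hypothetical:

```bash theme={null}
# Create a scratch repository shaped like the example monorepo.
repo=$(mktemp -d)/monorepo
mkdir -p "$repo/.claude" "$repo/packages/api" "$repo/packages/web" "$repo/packages/shared"
cd "$repo" || exit 1
touch package.json .claude/settings.json \
  packages/api/index.ts packages/web/index.ts packages/shared/index.ts
git init -q
git add -A
git -c user.name=demo -c user.email=demo@example.com commit -qm "initial commit"

# Add a worktree without writing any files yet (hypothetical branch name).
git worktree add -q --no-checkout -b sparse-demo ../wt
cd ../wt || exit 1

# Assumption: cone mode approximates sparsePaths. List the same directories.
git sparse-checkout set --cone .claude packages/api packages/shared
git checkout -q sparse-demo

ls packages
```

The worktree holds `package.json`, `.claude/`, and the two listed packages, while `packages/web/` stays off disk.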

> [!NOTE]
>
> Sparse checkout requires git to enable `extensions.worktreeConfig` in the repository's shared `.git/config` while a sparse worktree exists. Claude Code removes that entry after the last worktree is removed, but only if Claude Code added it.

To avoid duplicating large directories like `node_modules` across worktrees, pair `sparsePaths` with `symlinkDirectories` in the same `.claude/settings.json`:

```json .claude/settings.json theme={null}
{
  "worktree": {
    "sparsePaths": [
      ".claude",
      "packages/api",
      "packages/shared"
    ],
    "symlinkDirectories": [
      "node_modules"
    ]
  }
}
```

This creates a symlink from each worktree's `node_modules/` back to the main repository's copy rather than duplicating it on disk.

> [!NOTE]
>
> The `sparsePaths` and `symlinkDirectories` settings are read from your starting directory before the worktree is created. After creation, the session's working directory is the worktree root, not the subdirectory you launched from. Project settings inside the worktree therefore load from the worktree root's `.claude/settings.json`, the checked-out copy of the repository root's file. Put any other settings you need inside worktrees, such as permission rules or hooks, in the repository root's `.claude/settings.json`.

For the full worktree settings reference, see [Worktree settings](/docs/en/settings-reference#worktree).

### Grant access across packages or repositories

This section applies when you start Claude from a subdirectory, or when a task spans multiple checkouts. If you start from the repository root in a single large tree, Claude already has access to every file and you can skip this.

When you start Claude from `packages/api/`, it can read and write files within that directory. If a task requires changes across packages, such as updating a shared type that both `api` and `web` import, you need to grant access to the sibling directory. The same mechanism grants access to a separately checked-out repository.

The `additionalDirectories` setting, under `permissions` in `.claude/settings.json`, gives Claude access to directories outside the working directory. The example below grants access to two sibling packages:

```json packages/api/.claude/settings.json theme={null}
{
  "permissions": {
    "additionalDirectories": [
      "../shared",
      "../web"
    ]
  }
}
```

Relative paths resolve against the directory you start Claude from. With this configuration, Claude can read and edit files in `packages/shared/` and `packages/web/` while working from `packages/api/`.
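
The sketch below shows why the starting directory matters. The `resolve_dirs` helper is hypothetical and only mimics the resolution rule with `cd`:

```bash theme={null}
# Build a scratch copy of the package layout.
root=$(mktemp -d)/monorepo
mkdir -p "$root/packages/api" "$root/packages/web" "$root/packages/shared"

# Hypothetical helper: resolve each entry against the starting directory in $1.
resolve_dirs() {
  start=$1
  shift
  for entry in "$@"; do
    if [ -d "$start/$entry" ]; then
      (cd "$start/$entry" && pwd)
    else
      echo "missing: $entry"
    fi
  done
}

resolve_dirs "$root/packages/api" ../shared ../web   # both sibling packages resolve
resolve_dirs "$root" ../shared                       # prints "missing: ../shared"
```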

You can also grant access at runtime without editing settings by passing `--add-dir` when you start Claude:

```bash theme={null}
claude --add-dir ../shared
```

However you add a directory, Claude can read and edit files in it. Whether the directory's CLAUDE.md, `.claude/rules/` files, and skills also load depends on how you added it:

| Added with | Loads CLAUDE.md and rules | Loads skills |
| :- | :- | :- |
| `additionalDirectories` setting | No | [When you set it in `.claude/settings.local.json`](/docs/en/permissions#load-skills-from-a-listed-directory), in v2.1.349 or later |
| `--add-dir` flag or `/add-dir` command | Only with the environment variable below | Yes |

To load CLAUDE.md and rules files from a directory added with `--add-dir` or `/add-dir`, set the `CLAUDE_CODE_ADDITIONAL_DIRECTORIES_CLAUDE_MD` environment variable:

```bash theme={null}
CLAUDE_CODE_ADDITIONAL_DIRECTORIES_CLAUDE_MD=1 claude --add-dir ../shared
```

The environment variable has no effect on directories listed in the `additionalDirectories` setting. See [Load from additional directories](/docs/en/memory#load-from-additional-directories) for details.

For sibling directories that everyone in this area needs, commit `additionalDirectories` to `.claude/settings.json`. For a personal selection or one-off access, use `.claude/settings.local.json` or pass `--add-dir` at launch.

## Add per-directory skills

Any subdirectory can define [skills](/docs/en/skills) scoped to its own stack. A skill loads on demand when Claude determines it's relevant.

Skills live under `.claude/skills/` inside the directory. Commit them alongside that area's code so anyone who clones the repository gets them. In a monorepo this can be one set of skills per package. In a large single-tree codebase it's one set per subsystem such as `src/db/.claude/skills/`.

Create a skill directory inside the subdirectory:

```bash theme={null}
mkdir -p packages/api/.claude/skills/api-testing
```

Then write `SKILL.md` inside that directory, here `packages/api/.claude/skills/api-testing/SKILL.md`. This example teaches Claude the API package's testing patterns:

```markdown packages/api/.claude/skills/api-testing/SKILL.md theme={null}
---
name: api-testing
description: Testing patterns for the API package. Use when writing or modifying tests in packages/api/.
---

## Test structure

Tests are in `src/__tests__/` mirroring the `src/` directory structure.
Each route file has a corresponding `.test.ts` file.

## Running tests

- All tests: `npm test`
- Single file: `npm test -- src/__tests__/routes/users.test.ts`
- Watch mode: `npm test -- --watch`

## Test utilities

- `src/__tests__/helpers/db.ts`: provides `setupTestDb()` and `teardownTestDb()` for database tests
- `src/__tests__/helpers/auth.ts`: provides `createTestUser()` and `getAuthToken()` for authenticated endpoints

## Patterns

- Use `supertest` for HTTP assertions, not raw fetch
- Always wrap database tests in a transaction that rolls back
- Mock external services in `src/__tests__/mocks/`
```

A different subdirectory holds different skills the same way: `packages/web/.claude/skills/component-patterns/` describes the frontend's component conventions. When Claude works on a file in `packages/api/`, it [can load](/docs/en/skills#discovery-from-parent-and-nested-directories) the api-testing skill. When it works on a file in `packages/web/`, it can load the component-patterns skill.

You can also scope a skill by file pattern instead of by placement. The [`paths` frontmatter field](/docs/en/skills#frontmatter-reference) takes glob patterns, and Claude loads the skill automatically when it works with matching files. Use this for a skill that lives in the repository root's `.claude/skills/` but applies only to certain files, such as a database-migration skill scoped to `**/migrations/**`.
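
A minimal sketch of that migration skill follows. The `db-migrations` name and its description are hypothetical, and the list form of `paths` is an assumption to check against the frontmatter reference:

```bash theme={null}
# Run from the repository root (hypothetical skill name).
mkdir -p .claude/skills/db-migrations

# Quote the glob: an unquoted YAML value starting with * is parsed as an alias.
cat > .claude/skills/db-migrations/SKILL.md <<'EOF'
---
name: db-migrations
description: Writing or modifying database migrations in any package.
paths:
  - "**/migrations/**"
---

Never edit a migration after it has merged. Add a new migration instead.
EOF
```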

For more on creating and organizing skills, see [Skills](/docs/en/skills).

### Keep skills discoverable

With skills spread across many directories, the list Claude chooses from can grow large. Claude picks a skill by reading every discovered skill's name and description, and only the chosen skill's full content loads into context. This section covers how to keep that list small.

Which skills are in scope depends on where you start Claude:

* **From a subdirectory such as `packages/api/`**: skills from that directory, every parent up to the repository root, and the user and enterprise levels
* **From the repository root**: root skills, plus skills from subdirectories Claude touches during the session, which can accumulate into the hundreds
* **After adding a sibling with [`--add-dir`](#grant-access-across-packages-or-repositories)**: that sibling's skills load too

Names always load, but [when there are many, some skills lose their descriptions entirely](/docs/en/skills#skill-descriptions-are-cut-short), which can strip the keywords Claude uses to decide whether a skill applies. Keep descriptions short and lead with words a request would contain, like "writing or modifying tests in `packages/api/`".
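
To find descriptions worth trimming, you can rank them by length. This sketch assumes each `description:` fits on one line, and the `skill_lengths` helper is hypothetical:

```bash theme={null}
# Hypothetical helper: print "length<TAB>path" for each skill, longest description first.
skill_lengths() {
  find "$1" -path '*/.claude/skills/*/SKILL.md' ! -path '*/node_modules/*' |
    while IFS= read -r file; do
      # Assumption: the description is a single-line frontmatter value.
      desc=$(sed -n 's/^description: *//p' "$file" | head -n 1)
      printf '%s\t%s\n' "${#desc}" "$file"
    done | sort -rn
}

# Run from the repository root to cover every package.
skill_lengths .
```

The number of lines also tells you how many project skills exist across the tree.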

For skills that many directories share, such as PR conventions or a deploy checklist, place them in the repository root's `.claude/skills/` so they load from any starting directory. When shared skills need their own version history or must work across repositories, package them as a [plugin](/docs/en/plugins/overview) instead. Plugin skills use a `plugin-name:skill-name` namespace, so they never collide with per-directory skills. A platform team can version and update them in one place.

To find which skills go unused, enable the OpenTelemetry [logs exporter](/docs/en/monitoring-usage) and set `OTEL_LOG_TOOL_DETAILS=1` so skill names are recorded verbatim instead of redacted. The [`skill_activated` event](/docs/en/monitoring-usage#skill-activated-event) fires on every invocation: `skill.name` records which skill ran, and `invocation_trigger` records whether a command, Claude, or a nested skill invoked it. Skills that rarely or never appear in these events are candidates to consolidate or retire.
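
One possible environment for this is sketched below. Only `OTEL_LOG_TOOL_DETAILS` comes from this page. The other variables and the local collector address are assumptions to confirm in the monitoring documentation:

```bash theme={null}
# Assumption: these variables turn on telemetry and send logs over OTLP.
export CLAUDE_CODE_ENABLE_TELEMETRY=1
export OTEL_LOGS_EXPORTER=otlp
export OTEL_EXPORTER_OTLP_PROTOCOL=grpc

# Hypothetical collector address; replace it with your own.
export OTEL_EXPORTER_OTLP_ENDPOINT=http://localhost:4317

# Record skill names verbatim instead of redacted.
export OTEL_LOG_TOOL_DETAILS=1
```

Run `claude` from the same shell so it inherits these variables.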

## Centralize conventions when layering stops scaling

Per-directory CLAUDE.md files can become hard to govern as the codebase grows. Conventions drift, files go stale, and no one owns the root. Solving that typically falls to the team that maintains the repository's Claude Code setup rather than to each developer working in their own area.

Move conventions and reference content out of always-loaded CLAUDE.md and into mechanisms that load on demand:

* [Skills](/docs/en/skills): reference material Claude loads only when relevant to the task
* [Plugins](/docs/en/plugins/overview): versioned bundles of skills, hooks, and commands that a platform team owns centrally and can [install for everyone through managed settings](/docs/en/plugins/org#pre-install-and-require-plugins)
* [MCP servers](/docs/en/mcp): if your organization already runs a code search or RAG index over the repository, expose it as an MCP tool so Claude queries it instead of reading files directly

See [server-managed or endpoint-managed settings](/docs/en/server-managed-settings#choose-between-server-managed-and-endpoint-managed-settings) for how platform teams can enforce these centrally.

### Recommend the right plugin at session start

Once conventions live in plugins, a teammate starting Claude in an unfamiliar part of the tree has no signal about which plugin that area's owners maintain. A [`SessionStart` hook](/docs/en/hooks#sessionstart) can close that gap: when the hook prints plain text to stdout, Claude Code adds it to Claude's context before the first prompt.

For example, you can write a script that reads the launch directory from the [hook input](/docs/en/hooks#common-input-fields), looks it up in a path-to-plugin map committed to the repository, and prints the recommendation for Claude to relay in its first reply. See [Automate actions with hooks](/docs/en/hooks-guide) to write and register the hook.
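
The lookup could look like the sketch below. It assumes the hook input is JSON on stdin with a `cwd` field. The map format, the plugin names, and the `recommend_plugin` helper are hypothetical:

```bash theme={null}
# Hypothetical map: one "path plugin" pair per line, committed to the repository.
tmp=$(mktemp -d)
printf '%s\n' \
  'packages/api backend-conventions' \
  'packages/web frontend-conventions' > "$tmp/plugin-map.txt"

# Hypothetical helper: read hook input on stdin, look up the map file in $1.
recommend_plugin() {
  # Assumption: "cwd" is a string with no escaped quotes.
  cwd=$(sed -n 's/.*"cwd" *: *"\([^"]*\)".*/\1/p')
  while read -r area plugin; do
    # The trailing slash matches both the directory itself and anything below it.
    case "$cwd/" in
      */"$area"/*)
        echo "This area uses the $plugin plugin. Mention it in your first reply."
        return 0
        ;;
    esac
  done < "$1"
}

# Simulate a session started inside the API package.
printf '{"cwd": "/home/user/monorepo/packages/api/src"}\n' | recommend_plugin "$tmp/plugin-map.txt"
```

The script prints nothing for unmapped directories, so those sessions gain no extra context.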

## Put it together

The combined configuration below uses the monorepo layout. The same files work for any subdirectory in a large single tree. Because project settings aren't inherited from parent directories, each subdirectory's `.claude/settings.json` must be self-contained rather than layered on a root file.

The example commits `worktree`, `additionalDirectories`, and the `Read` deny rules in `packages/api/.claude/settings.json` so every developer in `packages/api/` gets the same sibling access, sparse paths, and exclusions:

```json packages/api/.claude/settings.json theme={null}
{
  "worktree": {
    "sparsePaths": [
      ".claude",
      "packages/api",
      "packages/shared"
    ],
    "symlinkDirectories": [
      "node_modules"
    ]
  },
  "permissions": {
    "additionalDirectories": [
      "../shared"
    ],
    "deny": [
      "Read(./**/dist/**/*)",
      "Read(./**/build/**/*)"
    ]
  }
}
```

Because this session starts from `packages/api/`, sibling packages' CLAUDE.md files are already out of scope, so `claudeMdExcludes` is not needed here. Add it to the repository root's `.claude/settings.local.json` instead if you also start sessions from the root.

The `additionalDirectories` entry applies when you start Claude from `packages/api/` directly. Inside a worktree created from this session, the working directory is the worktree root, so this settings file does not load. `packages/shared/` is already reachable inside the worktree without it, because it's listed in `sparsePaths`. The deny rules, however, need a second copy in the repository root's `.claude/settings.json` so worktree sessions pick them up, as the [worktree settings note](#check-out-only-the-directories-you-need) describes:

```json .claude/settings.json theme={null}
{
  "permissions": {
    "deny": [
      "Read(./**/dist/**/*)",
      "Read(./**/build/**/*)"
    ]
  }
}
```

After setup, the repository has this layout:

```text theme={null}
monorepo/
  CLAUDE.md
  .claude/settings.json                           # deny rules for worktree sessions
  packages/
    api/
      CLAUDE.md
      .claude/settings.json                       # worktree, additionalDirectories, deny rules
      .claude/skills/api-testing/SKILL.md
    web/
      CLAUDE.md
      .claude/skills/component-patterns/SKILL.md
    shared/
      CLAUDE.md
```

With this setup, a session started from `packages/api/`:

* Loads the root CLAUDE.md and `packages/api/CLAUDE.md`, and skips `packages/web/CLAUDE.md`
* Can read and edit files in `packages/api/` and `packages/shared/`
* Blocks reads of build output under `dist/` and `build/` in `packages/api/`
* Has the api-testing skill available on demand
* Creates worktrees containing `.claude/`, `packages/api/`, `packages/shared/`, and root-level files, with the deny rules applied across the worktree from the root settings file

## Scope and plan changes that span packages

The configuration above controls what Claude sees. When a single change touches several packages, such as updating a shared type along with every call site that uses it, how you scope and sequence the task also affects the result.

Two techniques help keep a cross-package change consistent:

* **Give Claude the whole change in one session**: when you hand over the shared edit and its call sites together, Claude applies the same decisions to every edit instead of re-deriving them per package
* **Plan before editing**: plan first in [plan mode](/docs/en/permission-modes#analyze-before-you-edit-with-plan-mode), and Claude writes the plan to a file. A long cross-package session [compacts its context](/docs/en/context-window#what-survives-compaction) as it goes. Claude Code re-injects the plan file after each compaction, so the plan survives where conversation history may not
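
To scope the session, it can help to list the packages that mention the shared type first. This sketch uses a plain text search, which can also match comments and strings. The `UserProfile` type, the sample files, and the `affected_packages` helper are hypothetical:

```bash theme={null}
# Build a scratch tree where two of three packages use a hypothetical shared type.
root=$(mktemp -d)
mkdir -p "$root/packages/api/src" "$root/packages/web/src" "$root/packages/shared/src"
echo 'export type UserProfile = { id: string };' > "$root/packages/shared/src/types.ts"
echo 'let current: UserProfile;' > "$root/packages/api/src/users.ts"
echo 'export const title = "Home";' > "$root/packages/web/src/home.ts"

# Hypothetical helper: print each package with a TypeScript file containing the word in $2.
affected_packages() {
  (cd "$1/packages" &&
    grep -rlw --include='*.ts' --include='*.tsx' --exclude-dir=node_modules "$2" . |
    cut -d/ -f2 | sort -u)
}

affected_packages "$root" UserProfile   # prints "api" and "shared"
```

If the list names several packages, start from the repository root, or start from one package and pass the others with `--add-dir`.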

## Next steps

Once this configuration is in place, you can refine it:

* Use [hooks](/docs/en/hooks-guide) to run per-directory linters or type-checkers after Claude edits files
* Review [Manage costs effectively](/docs/en/costs) to understand how codebase size affects token usage and how to set spend limits before a wider rollout
* Read [How Claude Code works in large codebases](https://claude.com/blog/how-claude-code-works-in-large-codebases-best-practices-and-where-to-start) on the Claude blog for organizational rollout patterns and ownership models that sit above the per-repository configuration on this page