# Connect Claude Code to tools via MCP
Source: https://code.claude.com/docs/en/mcp

Learn how to connect Claude Code to your tools with the Model Context Protocol.

Claude Code can connect to hundreds of external tools and data sources through the [Model Context Protocol (MCP)](https://modelcontextprotocol.io/introduction), an open source standard for AI-tool integrations. MCP servers give Claude Code access to your tools, databases, and APIs.

Connect a server when you find yourself copying data into chat from another tool, like an issue tracker or a monitoring dashboard. Once connected, Claude can read and act on that system directly instead of working from what you paste.

If you're connecting your first server, start with the [MCP quickstart](/docs/en/mcp-quickstart) for a step-by-step walkthrough. This page is the full reference.

## What you can do with MCP

With MCP servers connected, you can ask Claude Code to:

* **Implement features from issue trackers**: "Add the feature described in JIRA issue ENG-4521 and create a PR on GitHub."
* **Analyze monitoring data**: "Check Sentry and Statsig for usage of the feature described in ENG-4521."
* **Query databases**: "Find emails of 10 random users who used feature ENG-4521, based on our PostgreSQL database."
* **Integrate designs**: "Update our standard email template based on the new Figma designs that were posted in Slack."
* **Automate workflows**: "Create Gmail drafts inviting these 10 users to a feedback session about the new feature."
* **React to external events**: an MCP server can also act as a [channel](/docs/en/channels) that pushes messages into your session, so Claude reacts to Telegram messages, Discord chats, or webhook events while you're away.

## Find and build MCP servers

Browse reviewed connectors in the [Anthropic Directory](https://claude.ai/directory). Directory connectors use the same MCP infrastructure as Claude Code, so you can add any remote server listed there with `claude mcp add`.

> [!WARNING]
>
> Verify you trust each server before connecting it. Servers that fetch external content can expose you to [prompt injection risk](/docs/en/security#protect-against-prompt-injection).

To build your own server, see the [MCP server guide](https://modelcontextprotocol.io/docs/develop/build-server) for protocol fundamentals and the [Claude connector building docs](https://claude.com/docs/connectors/building) for authentication, testing, and Directory submission.

You can also have Claude scaffold a server for you with the official [`mcp-server-dev` plugin](https://github.com/anthropics/claude-plugins-official/tree/main/plugins/mcp-server-dev).

**1. Install the plugin**

To install in the VS Code extension or desktop app, follow [Install a plugin](/docs/en/plugins/install#install-a-plugin).

In a terminal, run `claude`, then paste this command at the Claude Code prompt:

```
/plugin install mcp-server-dev@claude-plugins-official
```

In the panel that opens, select **Install for you (user scope)** to install for all your projects. The install is done when you see `Plugin is now active.`

To fix an install error, search for its message in [Troubleshoot plugins](/docs/en/plugins/troubleshooting).

**2. Run the build skill**

To start building your server, run the plugin's build skill at the Claude Code prompt:

```
/mcp-server-dev:build-mcp-server
```

Claude asks about your use case and scaffolds a remote HTTP or local stdio server.

## Installing MCP servers

You can add an MCP server in four ways, depending on where it runs and which transport it supports:

### Option 1: Add a remote HTTP server

HTTP is the recommended transport for remote MCP servers and the one most widely supported by cloud-based services.

```bash theme={null}
# Basic syntax
claude mcp add --transport http <name> <url>

# Real example: Connect to Notion
claude mcp add --transport http notion https://mcp.notion.com/mcp

# Example with Bearer token
claude mcp add --transport http secure-api https://api.example.com/mcp \
  --header "Authorization: Bearer your-token"
```

When configuring MCP servers via JSON in `.mcp.json`, `~/.claude.json`, or `claude mcp add-json`, the `type` field accepts `streamable-http` as an alias for `http`. The MCP specification uses the name `streamable-http` for this transport, so configurations copied from server documentation work without modification.

A JSON entry that has a `url` but no `type` is a configuration error, because Claude Code reads an entry with no `type` as a stdio server. Claude Code skips that server and reports `MCP server "<name>" has a "url" but no "type"; add "type": "http" (or "sse" / "ws") to this entry`.
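
As a minimal sketch of a well-formed remote entry, the commands below write a `.mcp.json` file whose `url` is paired with an explicit `type`. The server name `docs-api` and its URL are hypothetical, and the file goes into a scratch directory so it doesn't overwrite a real project's configuration.

```bash
# Scratch directory, so no existing .mcp.json is overwritten
project_dir=$(mktemp -d)

# Hypothetical server name and URL; "streamable-http" is the alias for "http"
cat > "$project_dir/.mcp.json" <<'EOF'
{
  "mcpServers": {
    "docs-api": {
      "type": "streamable-http",
      "url": "https://mcp.example.com/mcp"
    }
  }
}
EOF
```

Deleting the `type` line from this entry produces the configuration error described above.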

Only an SDK host application, such as an [Agent SDK](/docs/en/agent-sdk/mcp) application or the [desktop app](/docs/en/desktop), can register an in-process `"type": "sdk"` server. Claude Code skips a `"type": "sdk"` entry in `.mcp.json`, `~/.claude.json`, or settings and reports `Skipped — MCP server "<name>" declares type "sdk", which only an SDK host application can register`.

> [!NOTE]
>
> In `--output-format stream-json` runs, Claude Code also reports a skipped `--mcp-config` entry in the `system/init` event's [`mcp_server_errors` field](/docs/en/headless#stream-responses), so scripts can detect that the server never loaded.
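
A script could detect a skipped entry roughly as follows. Each event is one line of compact JSON, the init event contains `"subtype":"init"`, and `mcp_server_errors` is an array whose key is omitted when there are no errors. The helper name is hypothetical.

```bash
# Hypothetical helper: succeeds when a saved stream-json file reports skipped servers.
# mcp_server_errors is a JSON array, omitted when there are no errors.
has_mcp_server_errors() {
  # Match an opening bracket followed by anything other than a closing bracket
  grep '"subtype":"init"' "$1" | grep -q '"mcp_server_errors":\[[^]]'
}
```

Redirect the run's output to a file, then pass that file to `has_mcp_server_errors`. For anything beyond a yes-or-no check, use a real JSON parser instead of `grep`.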

### Option 2: Add a remote SSE server

> [!WARNING]
>
> The SSE (Server-Sent Events) transport is deprecated. Use HTTP servers instead, where available.

Some services still expose only an SSE endpoint. Add these with the same `claude mcp add --transport http <name> <url>` command as [an HTTP server](#option-1-add-a-remote-http-server). Claude Code tries the HTTP transport first and switches to SSE when the server doesn't accept it. The automatic switch requires Claude Code v2.1.265 or later.

On an earlier version, or to connect over SSE directly, pass `--transport sse` instead:

```bash theme={null}
# Basic syntax
claude mcp add --transport sse <name> <url>

# Example with authentication header
claude mcp add --transport sse private-api https://api.company.com/sse \
  --header "X-API-Key: your-key-here"
```
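
If a setup script for an SSE-only endpoint has to run on machines with different Claude Code versions, it can pick the flag value from the version number. This is a sketch with a hypothetical helper name, and it assumes a plain `major.minor.patch` version string as input.

```bash
# Hypothetical helper: prints the --transport value to use for an SSE-only endpoint.
# Assumption: $1 is a plain major.minor.patch string.
pick_transport() {
  min=2.1.265  # first version with the automatic switch from HTTP to SSE
  # Sort both versions numerically, field by field, and keep the lower one
  lowest=$(printf '%s\n%s\n' "$min" "$1" | sort -t. -k1,1n -k2,2n -k3,3n | head -n 1)
  if [ "$lowest" = "$min" ]; then echo http; else echo sse; fi
}

pick_transport 2.1.265  # prints http
pick_transport 2.1.99   # prints sse
```

The numeric sort matters here: compared as text, `2.1.99` would look newer than `2.1.265`.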

### Option 3: Add a local stdio server

Stdio servers run as local processes on your machine. They suit custom scripts and tools that need direct system access.

Claude Code sets [`CLAUDE_PROJECT_DIR`](/docs/en/hooks#reference-scripts-by-path) in the spawned server's environment. To resolve paths without depending on the working directory, read it from inside your server process, for example `process.env.CLAUDE_PROJECT_DIR` in Node or `os.environ["CLAUDE_PROJECT_DIR"]` in Python.

This variable is set in the server's environment, not in Claude Code's own environment. If you reference it through `${VAR}` expansion in the `command` or `args` of a project-scoped `.mcp.json` entry, or of a local- or user-scoped server entry in `~/.claude.json`, give it a default such as `${CLAUDE_PROJECT_DIR:-.}`. Plugin-provided MCP configurations substitute `${CLAUDE_PROJECT_DIR}` directly and don't need the default.

```bash theme={null}
# Basic syntax
claude mcp add [options] <name> -- <command> [args...]

# Real example: Add Airtable server
claude mcp add --env AIRTABLE_API_KEY=YOUR_KEY --transport stdio airtable \
  -- npx -y airtable-mcp-server
```

> [!NOTE]
>
> For stdio servers, the `--` (double dash) separates Claude's own options, such as `--transport`, `--env`, and `--scope`, from the command and arguments that run the server. Everything after `--` is passed to the server untouched.
>
> For example:
>
> * `claude mcp add --transport stdio myserver -- npx <MCP_SERVER_PACKAGE>` → runs `npx <MCP_SERVER_PACKAGE>`
> * `claude mcp add --env KEY=value --transport stdio myserver -- python server.py --port 8080` → runs `python server.py --port 8080` with `KEY=value` in its environment
>
> Without `--`, Claude Code would try to parse the server's flags, like `--port` above, as its own options.
>
> `--env` accepts multiple `KEY=value` pairs. If the server name comes directly after `--env`, the CLI reads the name as another pair and rejects it, so place at least one other option, such as `--transport stdio`, between `--env` and the server name.
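
The two places `CLAUDE_PROJECT_DIR` can appear look like this in a minimal sketch: with a default in a project-scoped entry, and read directly inside the server process. The server name `repo-tools`, the script path, and the helper name are hypothetical.

```bash
# Scratch directory, so no existing .mcp.json is overwritten
project_dir=$(mktemp -d)

# The quoted EOF keeps the shell from expanding ${...} while writing the file.
# Hypothetical server name and script path.
cat > "$project_dir/.mcp.json" <<'EOF'
{
  "mcpServers": {
    "repo-tools": {
      "command": "node",
      "args": ["${CLAUDE_PROJECT_DIR:-.}/tools/server.js"]
    }
  }
}
EOF

# Hypothetical helper for use inside the server process, where the variable is set
project_path() {
  printf '%s/%s\n' "$CLAUDE_PROJECT_DIR" "$1"
}
```

When the variable is unset in Claude Code's own environment, the `args` value falls back to `./tools/server.js`, which depends on the working directory. Paths built inside the server process don't.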

#### How Claude Code stops a stdio server

When Claude Code disconnects a stdio server, for example when your session ends, it signals the server process and waits briefly for it to exit before forcing it to stop. If your server saves state or removes lock files at shutdown, handle the signal for your platform and finish within that time:

* **On macOS and Linux**: Claude Code sends `SIGINT`, then `SIGTERM` if the process is still running 100 milliseconds later, then `SIGKILL` after a further 400 milliseconds.
* **On Windows**: Claude Code closes the server's stdin, then ends the server's process tree if the process is still running 300 milliseconds later.
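
A server that treats a signal and end of input as the same shutdown request covers both sequences. The sketch below shows only that cleanup pattern and doesn't implement the MCP protocol; the function name and lock file are hypothetical.

```bash
# Hypothetical server loop: $1 is the path of a lock file to hold while running
serve() {
  lock_file=$1
  : > "$lock_file"

  # Runs once when the process exits; keep this work well under the time limit
  trap 'rm -f "$lock_file"' EXIT
  # macOS and Linux sequence: exit on SIGINT or SIGTERM, which fires the EXIT trap
  trap 'exit 0' INT TERM

  # Windows sequence: the loop ends when stdin closes
  while IFS= read -r request; do
    : # a real server would handle "$request" here
  done
}
```

Call `serve` as the last line of the script so the process exits as soon as the loop ends. From the timings above, cleanup has about 500 milliseconds in total on macOS and Linux (100 + 400) and 300 milliseconds on Windows. `SIGKILL` can't be trapped.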

### Option 4: Add a remote WebSocket server

WebSocket servers hold a persistent bidirectional connection. Use HTTP instead if you need OAuth, the `claude mcp add --transport` flag, or [MCP events](#mcp-events).

Configure WebSocket servers in `.mcp.json` or with `claude mcp add-json`:

```bash theme={null}
claude mcp add-json socket-server \
  '{"type":"ws","url":"wss://mcp.example.com/socket","headers":{"Authorization":"Bearer YOUR_TOKEN"}}'
```

Authentication is header-only, so pass a static token in `headers` or generate one at connect time with [`headersHelper`](#use-dynamic-headers-for-custom-authentication).
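
For the `.mcp.json` route, a sketch of the same server could reference the token through a `${VAR}` expansion so the secret stays out of a committed file. The variable name `SOCKET_SERVER_TOKEN` is hypothetical, and the file goes into a scratch directory.

```bash
# Scratch directory, so no existing .mcp.json is overwritten
project_dir=$(mktemp -d)

# The quoted EOF writes ${SOCKET_SERVER_TOKEN} literally (hypothetical variable name)
cat > "$project_dir/.mcp.json" <<'EOF'
{
  "mcpServers": {
    "socket-server": {
      "type": "ws",
      "url": "wss://mcp.example.com/socket",
      "headers": {
        "Authorization": "Bearer ${SOCKET_SERVER_TOKEN}"
      }
    }
  }
}
EOF
```

Export the variable in your shell before you start Claude Code.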

### Add a server from setup instructions written for another client

MCP servers aren't specific to Claude Code, so a server's setup instructions may be written for Claude Desktop, Cursor, or another MCP client and give no `claude mcp add` command. To add the server, look in those instructions for a URL, a launch command, or a JSON block:

* **A URL** such as `https://mcp.example.com/mcp`: the server is remote.
* **A launch command** such as `npx -y <MCP_SERVER_PACKAGE>`: the server runs on your machine.
* **An `mcpServers` JSON block**: configuration written for another client's settings file.

Each of these maps to one of the four options in [Installing MCP servers](#installing-mcp-servers). Find the one you have below to turn it into a command Claude Code accepts. Each command writes to [local scope](#local-scope) unless you add `--scope project` or `--scope user`.

#### Add a server from a URL

A URL means the server is remote. For an `https://` endpoint, add it with `--transport http`, or follow [Option 2](#option-2-add-a-remote-sse-server) when the instructions say the endpoint uses SSE. For a `wss://` endpoint, use [Option 4](#option-4-add-a-remote-websocket-server) instead, since `--transport` doesn't accept `ws`:

```bash theme={null}
claude mcp add --transport http example https://mcp.example.com/mcp
```

If the instructions also give an API key or token header, pass it with `--header` as shown in [Option 1](#option-1-add-a-remote-http-server).

#### Add a server from an `npx`, `uvx`, or binary command

A launch command means the server runs as a local stdio process. Put the whole command after `--`, so Claude Code passes flags such as `-y` to the command that starts the server instead of reading them as its own options. Pass any environment variables the instructions ask for with `--env`, after the server name and before `--`:

```bash theme={null}
claude mcp add <name> --env <KEY>=<value> -- npx -y <MCP_SERVER_PACKAGE>
```

[Option 3](#option-3-add-a-local-stdio-server) covers the `--` separator in full.

#### Add a server from an `mcpServers` JSON block

An `mcpServers` block written for another MCP client, such as Claude Desktop, uses the same wrapper key and entry shape that Claude Code reads. Pass `claude mcp add-json` the server's own entry, which is the object under the server's key inside `mcpServers`, not the wrapper. Two kinds of entry need a repair first:

* **A `url` with no `type`**: add `"type": "http"`, `"type": "sse"`, or `"type": "ws"` to match the endpoint. Claude Code reads an entry with no `type` as a stdio server, so a `url` entry without a `type` fails.
* **A key with characters other than letters, numbers, hyphens, and underscores**: pick a server name that uses only those characters. If the key already uses only those characters, use it as the server name.

For example, this block:

```json theme={null}
{
  "mcpServers": {
    "example": {
      "command": "npx",
      "args": ["-y", "<MCP_SERVER_PACKAGE>"]
    }
  }
}
```

becomes this command:

```bash theme={null}
claude mcp add-json example '{"command":"npx","args":["-y","<MCP_SERVER_PACKAGE>"]}'
```
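
The two repairs can be sketched as small shell helpers for a remote entry. The helper names are hypothetical, and the sketch assumes the URL contains no characters that need JSON escaping. A URL alone doesn't reveal an SSE endpoint, so set `"type": "sse"` by hand when the instructions call for it.

```bash
# Hypothetical helper: replace each disallowed byte in a key with a hyphen
server_name() {
  printf '%s' "$1" | LC_ALL=C tr -c 'A-Za-z0-9_-' '-'
}

# Hypothetical helper: wss:// means WebSocket; assume HTTP for anything else
entry_type() {
  case $1 in
    wss://*) echo ws ;;
    *) echo http ;;
  esac
}

# Hypothetical helper: $1 is the original key, $2 is the URL (assumed JSON-safe)
add_remote_entry() {
  entry=$(printf '{"type":"%s","url":"%s"}' "$(entry_type "$2")" "$2")
  claude mcp add-json "$(server_name "$1")" "$entry"
}
```

For example, `add_remote_entry "acme.tools/v2" https://mcp.example.com/mcp` adds an `http` server named `acme-tools-v2`.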

[Add MCP servers from JSON configuration](#add-mcp-servers-from-json-configuration) covers shell escaping and the `--scope` flag for `add-json`. To share the server with your team instead, add `--scope project`, or add the entry under `mcpServers` in `.mcp.json` at your project root and commit it. [Project scope](#project-scope) covers how Claude Code loads and approves that file.

Each `claude mcp add` and `claude mcp add-json` command prints an `Added ...` line on success. To check that Claude Code connected, run `claude mcp get <name>`; [Server status](#server-status) covers the statuses it shows and the approval step for `.mcp.json` servers.

### Managing your servers

After you add MCP servers, manage them with these commands:

```bash theme={null}
# List all configured servers
claude mcp list

# Get details for a specific server
claude mcp get notion

# Remove a server
claude mcp remove notion

# (within Claude Code) Check server status
/mcp
```

When you remove a remote server, Claude Code also deletes the OAuth tokens and client registration it stored for that server. Claude Code doesn't revoke the tokens at the authorization server that issued them. To revoke the tokens where the authorization server supports revocation, run [`claude mcp logout <name>`](#authenticate-from-the-command-line) in your shell before `claude mcp remove <name>`.
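
Order matters, because removal deletes the stored tokens that a revocation request needs. A minimal sketch with a hypothetical helper name:

```bash
# Hypothetical helper: revoke the tokens first, then delete the configuration.
revoke_and_remove() {
  claude mcp logout "$1"
  claude mcp remove "$1"
}
```

Run it as `revoke_and_remove notion`.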

#### Server status

`claude mcp add` confirms a successful add by printing an `Added ...` line, which means the configuration was written. If the command prints a `was not saved` message instead, see [MCP server was not saved or removed](/docs/en/errors#mcp-server-was-not-saved-or-removed); for a `may not have been saved` message, see [MCP server may not have been saved or removed](/docs/en/errors#mcp-server-may-not-have-been-saved-or-removed).

`claude mcp list` shows a health status next to each server it lists, such as `✔ Connected`, `! Needs authentication`, or `✘ Failed to connect`. A failure status means Claude Code couldn't connect to that server, not that the list command failed.

The following statuses report a configuration decision, so `claude mcp get <name>` prints them without connecting to the server, and `claude mcp list` prints all but `Rejected`:

* ``⏸ Pending approval (run `claude` here and approve when asked)``: a project-scoped server from `.mcp.json` that you haven't approved yet. Run `claude` in your terminal from the project folder and approve the server when asked.
* `Rejected (see disabledMcpjsonServers in settings)`: a `.mcp.json` server that a [`disabledMcpjsonServers`](/docs/en/settings-reference#disabledmcpjsonservers) entry rejects. If you rejected the server when asked, run this command from the project folder to reset your approvals and rejections of the project's servers:
  ```bash theme={null}
  claude mcp reset-project-choices
  ```
  Then run `claude` there and approve the server.
* `⊘ Disabled for this project (re-enable via /mcp)`: a server that the project's [`disabledMcpServers`](#disable-a-server-without-removing-it) list names. Turn the server back on from the `/mcp` panel.
* `✘ Blocked by enterprise managed policy`: a server that one of your organization's policies refuses. A server blocked by an allowlist, a denylist, or another restriction in [managed MCP configuration](/docs/en/managed-mcp#how-restrictions-appear-to-users) is hidden from both commands rather than shown with this status. Ask your administrator which policy blocks the server.
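
A failure status doesn't mean the list command failed, so a script has to read the status text. This sketch uses a hypothetical helper name and assumes `claude mcp list` prints each server and its status on one line. The status wording can change between versions.

```bash
# Hypothetical helper: prints servers that need attention and returns 1 if any do.
# Assumption: one server per output line, with the status text on that line.
check_mcp_health() {
  pattern='Needs authentication|Failed to connect|Connection error|Pending approval|Blocked by'
  # grep exits 1 when nothing matches, which is the healthy case here
  problems=$(claude mcp list | grep -E "$pattern" || true)
  if [ -n "$problems" ]; then
    printf '%s\n' "$problems"
    return 1
  fi
}
```

The pattern leaves out `Disabled for this project` because that status reflects a choice you made.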

#### Project server approvals and workspace trust

Until you trust the workspace by running `claude` in it and accepting the workspace trust dialog, `claude mcp list` and `claude mcp get` read `.mcp.json` approvals only from settings files that aren't checked into the repository. A cloned repository can't approve its own servers: in an untrusted folder, Claude Code ignores [`enableAllProjectMcpServers`](/docs/en/settings-reference#enableallprojectmcpservers) or [`enabledMcpjsonServers`](/docs/en/settings-reference#enabledmcpjsonservers) committed to the project's `.claude/settings.json`, and the server stays at `⏸ Pending approval` instead of being connected and health-checked.

Approvals from these sources still apply in an untrusted folder:

* your user `~/.claude/settings.json`
* managed settings
* settings passed with `--settings`

Claude Code also applies approvals from an untracked `.claude/settings.local.json`, but it runs git to check whether the file is tracked, and it runs that check only in a [trusted folder](/docs/en/permissions#project-allow-rules-and-workspace-trust). In a folder you've never trusted, Claude Code waits for the trust dialog before applying the file's approvals, unless the folder is your own configuration home: your home directory, or a directory whose `.claude` you've set as [`CLAUDE_CONFIG_DIR`](/docs/en/env-vars). Before v2.1.207, Claude Code applied approvals from an untracked `.claude/settings.local.json` even in a folder you'd never trusted.

A `disabledMcpjsonServers` entry in any settings file still rejects the server.
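
To approve one reviewed server from outside the repository, you could keep the approval in a separate file and pass it with `--settings`. This sketch assumes `enabledMcpjsonServers` takes an array of server names; the file name, server name, and helper name are hypothetical.

```bash
# Keep the approval outside the cloned repository (hypothetical file name)
settings_file="$(mktemp -d)/mcp-approvals.json"

# Assumption: the setting is an array of names from the project's .mcp.json
cat > "$settings_file" <<'EOF'
{
  "enabledMcpjsonServers": ["example"]
}
EOF

# Hypothetical helper: start Claude Code with that approval applied
claude_with_approvals() {
  claude --settings "$settings_file" "$@"
}
```

Listing servers by name is narrower than `enableAllProjectMcpServers`, which approves every server in the project's `.mcp.json`.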

#### Server status detail

In `/mcp`, including a server's menu there, and in the [`/plugin`](/docs/en/plugins/install) manager, a remote HTTP or SSE server you've used before can show a `cached` status such as `cached 2h ago · connects on first use · 5 tools`. Claude Code loaded the server's tool list from its discovery cache, saved in a previous session. The tools are available from your first message.

> [!NOTE]
>
> The discovery cache and its `cached` status require Claude Code v2.1.221 or later.

The discovery cache is off by default unless a gradual rollout has enabled it for your account. Set [`MCP_DISCOVERY_CACHE=1`](/docs/en/env-vars) to turn it on, or `0` to opt out of the rollout. To keep one server out of the cache, set the `discoveryCache` field to `false` in that server's configuration. Before v2.1.238, the cache was on by default.

When you select **Disable** or **Clear authentication** from a server's menu in `/mcp`, Claude Code also discards that server's cache entry. **Reconnect** discards it too on a connected or failed server; on a `cached` server, **Reconnect** connects the server now and keeps the entry. The next time Claude Code connects to the server after discarding the entry, it fetches the tool list from the server instead of from the cache.
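
The session-wide and per-server cache controls can be combined as in this sketch. The helper names are hypothetical, and it assumes `claude mcp add-json` saves the `discoveryCache` field as given and that the URL needs no JSON escaping.

```bash
# Hypothetical helper: start one session with the discovery cache turned on
claude_with_cache() {
  MCP_DISCOVERY_CACHE=1 claude "$@"
}

# Hypothetical helper: add an HTTP server that stays out of the cache.
# Assumption: add-json keeps the discoveryCache field; $2 is JSON-safe.
add_uncached_server() {
  entry=$(printf '{"type":"http","url":"%s","discoveryCache":false}' "$2")
  claude mcp add-json "$1" "$entry"
}
```

Opting a single server out may suit one whose tool list changes often between sessions.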

##### Connection failures and unconfigured servers

When a server's status is `✘ Failed to connect`, `claude mcp list` appends the failure detail to that status line, and `claude mcp get <name>` shows it on an `Issue:` line. The detail is the HTTP status or error code, plus any error text the server returned. The server's detail view in `/mcp` includes the same server-reported text in its `Issue:` row.

Claude Code redacts credential-like text from this detail and never includes the expanded server URL, which can carry secrets. Claude Code appends no detail to a `✘ Connection error` status, because the exception text it would print there can embed that URL.

When you complete authentication from `/mcp` and the connection still fails with an HTTP status or a transport error code, Claude Code adds that code and the origin of the server's URL to the message it prints after the attempt. The origin is the scheme and host, plus the port when the URL names one, such as `https://mcp.example.com`.

* The path and query never appear in that message.
* For a server in the local, project, or user [scope](#mcp-installation-scopes) or in managed MCP configuration, the origin shows the host as written in that configuration, so a `${VAR}` reference in the host isn't expanded in the message.
* For a failure with no status or error code, Claude Code shows the error text without the origin.
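
To work out which configured URL a reported origin belongs to, you can reduce your URLs by the same rule. This is an illustrative sketch of the rule above with a hypothetical helper name, not Claude Code's own code, and dropping a `user:password@` prefix is an assumption.

```bash
# Hypothetical helper: keep scheme, host, and port; drop path, query, and fragment.
# Assumption: any user:password@ prefix is dropped too.
url_origin() {
  printf '%s\n' "$1" |
    sed -E 's|^([A-Za-z][A-Za-z0-9+.-]*://)([^@/?#]*@)?([^/?#]*).*|\1\3|'
}

url_origin 'https://mcp.example.com:8443/mcp?key=secret'  # prints https://mcp.example.com:8443
url_origin 'https://${MCP_HOST}/mcp'                      # prints https://${MCP_HOST}
```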

A remote server whose configuration has an empty `url` shows as `not configured` in `/mcp`, in `claude mcp list`, and in the [`/plugin`](/docs/en/plugins/install) manager, and Claude Code doesn't attempt to connect to it. A plugin can include a placeholder entry like this for a connector you configure later, so Claude Code doesn't report it as an error or a setup issue. The server's detail view in `/mcp` reads `No URL configured for this server`; set the entry's `url` to connect it.

#### Configuration warnings

Claude Code warns about the configuration problems below. Each entry says what Claude Code checks and how to clear the warning:

* **Hidden whitespace**: Claude Code warns when an MCP config value carries hidden leading or trailing whitespace, which often comes from pasting a token with a trailing newline. Claude Code checks `command`, `url`, each `args` entry, and the values and key names under `env` and `headers`. Claude Code shows the warning in `claude mcp list` output and in `/mcp`, naming the affected fields without echoing their values, for example `Leading or trailing whitespace in: headers.Authorization`. Claude Code doesn't trim the whitespace and uses the values exactly as written, so edit the configuration to remove it.
* **Same name in more than one scope**: if you define the same server name in more than one [scope](#mcp-installation-scopes) with different endpoints, Claude Code warns about the conflict in `claude mcp list` output and in `/mcp`. Claude Code stores OAuth sign-ins per endpoint, so when you authenticate the definition that loads in one project, you still need to sign in separately in a project where a different definition loads. Keep the endpoint you want and remove the others with `claude mcp remove <name> --scope <scope>`. In the warning, Claude Code quotes each scope's endpoint as written in your configuration, with [`${VAR}` references](#environment-variable-expansion-in-mcp-json) unexpanded, so it never shows a resolved value such as an API key.
* **Reserved names**: Claude Code reserves the names of its built-in servers, including `workspace`, `claude-in-chrome`, `computer-use`, `Claude Preview`, and `Claude Browser`. If your configuration defines a server with a reserved name, Claude Code skips it at load time and shows a warning asking you to rename it. `claude mcp add` rejects a reserved name with an error. `Claude Preview` and `Claude Browser` both name the built-in server that the [Claude Code desktop app's preview pane](/docs/en/desktop#preview-your-app) uses.
* **Missing environment variable**: if a [`${VAR}` reference](#environment-variable-expansion-in-mcp-json) in a server's configuration names a variable that isn't set and has no `:-default`, Claude Code warns in `claude mcp list` output and in `/mcp`, naming the variable, and still loads the server with the `${VAR}` text unexpanded. Set the variable or add a `${VAR:-default}` fallback. In a remote server's `url` and `headers`, some credential variables [read as empty](#credential-variables-that-read-as-empty) instead, with no warning.
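
One way to avoid the hidden whitespace warning is to trim a pasted value before it reaches the configuration. A minimal sketch with hypothetical helper names:

```bash
# Hypothetical helper: succeeds when $1 starts or ends with whitespace
has_edge_whitespace() {
  case $1 in
    [[:space:]]* | *[[:space:]]) return 0 ;;
    *) return 1 ;;
  esac
}

# Hypothetical helper: strip leading and trailing whitespace, keep inner spaces
trim() {
  value=${1#"${1%%[![:space:]]*}"}            # remove the leading run
  value=${value%"${value##*[![:space:]]}"}    # remove the trailing run
  printf '%s' "$value"
}
```

With a token in a hypothetical `TOKEN` variable, pass `--header "Authorization: Bearer $(trim "$TOKEN")"` when you add the server.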

#### Tool availability

The `/mcp` panel shows the tool count next to each connected server and flags servers that advertise the tools capability but expose no tools.

##### Tool counts in a cloud session

In a [cloud session](/docs/en/claude-code-on-the-web), a count such as `3 of 13 tools available` means Claude can't use the other 10. Check for these causes, among others:

* **A deny rule in your repository's `.claude/settings.json` names the tool or its whole server**: if [your session reads that file](/docs/en/settings#settings-in-cloud-sessions), remove the [rule](/docs/en/permissions#mcp).
* **The tool's full name is over 128 characters**: follow [the steps for an over-long name](/docs/en/errors#mcp-tool-name-over-128-characters).
* **The server lists the tool for its own interface and not for Claude**: if you maintain the server, add `model` to the tool's `_meta.ui.visibility` to give Claude the tool. Otherwise, there's nothing to fix.
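
To rule out the length limit, measure the full name rather than the tool name alone. This sketch assumes the full name has the form `mcp__<server>__<tool>`; the helper name and the sample server and tool are hypothetical.

```bash
# Hypothetical helper. Assumption: the full name is mcp__<server>__<tool>.
check_tool_name() {
  full="mcp__${1}__${2}"
  if [ "${#full}" -gt 128 ]; then
    echo "too long: ${#full} characters"
  else
    echo "ok: ${#full} characters"
  fi
}

check_tool_name github create_issue  # prints ok: 25 characters
```

Under that assumption the server name counts toward the limit, so a shorter server name leaves more room for the tool name.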

##### Tools from a server that is still connecting

If your request needs tools from a server that is still connecting in the background, Claude waits for that server before continuing. How the wait happens depends on your configuration:

* **With [tool search](#scale-with-mcp-tool-search), the default**: the wait happens inside the `ToolSearch` call.
* **Without tool search**: Claude uses the `WaitForMcpServers` tool instead. Configurations without tool search include `ENABLE_TOOL_SEARCH=false` and a model earlier than Claude Opus 4.5, Claude Sonnet 4.5, and Claude Haiku 4.5 on Google Cloud's Agent Platform. For an `ANTHROPIC_BASE_URL` gateway, see [Tool search through an LLM gateway](#tool-search-through-a-gateway).
* **On a Microsoft Foundry [deployment hosted on Azure](https://platform.claude.com/docs/en/build-with-claude/claude-in-microsoft-foundry#hosting-options)**: Claude starts on the tool-search path rather than with `WaitForMcpServers`, since Claude Code learns that the deployment rejects tool search only from the API's response. After Claude Code switches that deployment to [upfront loading](#scale-with-mcp-tool-search), tools from a server that finishes connecting become available on Claude's next request.

With tool search enabled, when a server finishes connecting while Claude is working, Claude Code lists the server's tool names to Claude on its next request in the same turn. Claude can then search for and call those tools without waiting for your next message.

After you resume a session, Claude can call a tool from the saved conversation while the tool's MCP server is still connecting. While the server is on its first connection attempt, Claude Code holds the call for up to 10 seconds and runs it once the tool is available. If the server doesn't connect in time, the call fails with the `No such tool available` [tool error](/docs/en/errors#no-such-tool-available).

### Disable a server without removing it

Toggle a server off in the `/mcp` panel to stop Claude Code from connecting to it without losing its configuration. Claude Code still lists the server in `/mcp`, marked as disabled.

When you toggle a server, Claude Code records your choice per project in `~/.claude.json`, in one of two lists that cover disjoint sets of servers:

* `disabledMcpServers`: an opt-out list for user-configured servers, plugin servers, servers your organization [provides through managed settings](/docs/en/managed-mcp#provide-servers-through-managed-settings), the claude.ai connectors Claude Code [fetches itself](#how-connectors-reach-claude-code), and built-in servers that default to on. Claude Code doesn't connect to a server you list here. When you disable a claude.ai connector with the per-project `/mcp` toggle described in [Disable claude.ai connectors](#disable-claude-ai-connectors), Claude Code writes it to this list under its display name, for example `claude.ai Slack`.
* `enabledMcpServers`: an opt-in list for built-in servers that default to off, such as `computer-use`. To turn on `computer-use`, see [Enable computer use](/docs/en/computer-use#enable-computer-use).

Claude Code consults exactly one of the two lists for each server, so neither list overrides the other. If you add a regular server to `enabledMcpServers`, or a default-off built-in server to `disabledMcpServers`, Claude Code ignores the entry.
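
The rule can be modeled in a few lines. This is an illustration of the behavior described above, not Claude Code's implementation; the function names, the `default-off` and `regular` labels, and the list contents are hypothetical.

```bash
# Hypothetical list contents, one name per line so names can contain spaces
disabled_servers='notion
claude.ai Slack
computer-use'
enabled_servers='computer-use'

# Succeeds when $1 exactly matches a line of the list in $2
in_list() {
  printf '%s\n' "$2" | grep -Fxq -- "$1"
}

# Hypothetical model: $1 is the server name, $2 is "default-off" or "regular"
connects() {
  if [ "$2" = default-off ]; then
    in_list "$1" "$enabled_servers"      # only the opt-in list applies
  else
    ! in_list "$1" "$disabled_servers"   # only the opt-out list applies
  fi
}
```

In this model `connects computer-use default-off` succeeds even though the name also appears in the opt-out list, because that list isn't consulted for a default-off server.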

`disabledMcpServers` and `enabledMcpServers` are unrelated to [`enabledMcpjsonServers`](/docs/en/settings-reference#enabledmcpjsonservers) and [`disabledMcpjsonServers`](/docs/en/settings-reference#disabledmcpjsonservers), which control approval of servers defined in a project's `.mcp.json` file.

### MCP client runtimes

On v2.1.323 or later, Claude Code connects to MCP servers only through the v2 client runtime. That runtime is built on [MCP TypeScript SDK 2.x](https://ts.sdk.modelcontextprotocol.io/v2/) and supports MCP protocol revision 2026-07-28.

On the v2 runtime, outside [compatibility mode](#compatibility-mode), Claude Code:

* Asks HTTP, stdio, and claude.ai connector servers whether they support revision 2026-07-28 and uses it with those that do. Other servers connect with the handshake from before that revision.
* Fails an [MCP OAuth sign-in](#authenticate-with-remote-mcp-servers) whose authorization response names an unexpected issuer.
* Sends [MCP OAuth](#authenticate-with-remote-mcp-servers) credentials only to a token endpoint served over HTTPS or at `localhost`, `*.localhost`, `127.0.0.1`, or `::1`. Sign-in fails for a server whose token endpoint uses `http://` anywhere else, such as a device on your local network. See [Refusing to send credentials to non-https token endpoint](/docs/en/errors#refusing-to-send-credentials-to-non-https-token-endpoint).
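
If you run your own authorization server, you can compare its token endpoint against the last rule before you try to sign in. This sketch restates the rule with a hypothetical helper name and assumes a lowercase URL; it isn't Claude Code's own check.

```bash
# Hypothetical helper: succeeds when the token endpoint fits the rule above.
# Assumption: the scheme and host are lowercase.
token_endpoint_allowed() {
  case $1 in
    https://*) return 0 ;;
    http://*) ;;            # allowed only for the hosts checked below
    *) return 1 ;;
  esac
  rest=${1#http://}
  authority=${rest%%[/?#]*}   # drop path, query, and fragment
  hostport=${authority##*@}   # drop any user:password@ prefix
  case $hostport in
    '[::1]' | '[::1]':*) return 0 ;;   # IPv6 literals are bracketed in URLs
  esac
  case ${hostport%%:*} in
    localhost | *.localhost | 127.0.0.1) return 0 ;;
  esac
  return 1
}
```

For example, `http://localhost:8080/token` passes and `http://192.168.1.20/token` doesn't.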

Anthropic can keep a specific server on the earlier handshake, or off its [notification stream](#notification-streams-on-the-v2-runtime), with a feature flag that Claude Code fetches.

To change whether Claude Code asks servers about revision 2026-07-28, set the [`MCP_PROTOCOL_NEGOTIATION`](/docs/en/env-vars) environment variable to one of these values:

* **`auto`**: use this value if an upgraded stdio server still connects on the earlier handshake. Don't set `auto` if your session uses [channels](#push-messages-with-channels), because that value can stop channel messages.
* **`legacy`**: use this value to stop Claude Code from asking servers about that revision.

With the variable unset, Claude Code can skip asking a stdio server about that revision for 7 days, for example after the server exits when asked.

#### Compatibility mode

If you start Claude Code v2.1.323 or later with [`MCP_SDK_GENERATION=v1`](/docs/en/env-vars), it runs the v2 runtime in compatibility mode. In that mode, Claude Code uses the earlier handshake and weaker sign-in checks:

* Every server connects with the handshake from before protocol revision 2026-07-28, whatever value you set for `MCP_PROTOCOL_NEGOTIATION`
* Tool calls don't become [MCP tasks](#mcp-tasks-that-run-on-the-server)
* An [MCP OAuth sign-in](#authenticate-with-remote-mcp-servers) continues when the authorization response names an unexpected issuer, or names none where the server's metadata promises one
* MCP OAuth token requests can go to an `http://` token endpoint that isn't at `localhost`, `*.localhost`, `127.0.0.1`, or `::1`

> [!WARNING]
>
> With `MCP_SDK_GENERATION=v1` set, a sign-in can complete during an authorization server mix-up attack, and your credentials can cross the network unencrypted. Remove the variable when your servers work without it.

To check whether a session with an MCP server runs in compatibility mode, start it with `claude --debug-file /tmp/claude-debug.log` and search that file for `mcp runtime arm`. In compatibility mode, that line ends with `(source: env_v1_compat)`.
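
That search can be wrapped in a small check. The helper name is hypothetical, and the sketch relies only on the two strings quoted above.

```bash
# Hypothetical helper: succeeds when the debug log in $1 shows compatibility mode
in_compat_mode() {
  grep 'mcp runtime arm' "$1" | grep -q '(source: env_v1_compat)$'
}
```

After the session starts, run `in_compat_mode /tmp/claude-debug.log && echo "compatibility mode"` from another terminal where the function is defined.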

### Dynamic tool updates

An MCP server can change the tools, prompts, or resources it offers while connected and send a `list_changed` notification. When one arrives:

* **In an interactive terminal session**, Claude Code fetches the updated list from that server, so you don't need to reconnect it.
* **In [non-interactive mode](/docs/en/headless) with the `-p` flag and in the [Agent SDK](/docs/en/agent-sdk/overview)**, Claude Code refreshes only the tool list on these notifications.

If a refresh request fails, Claude Code keeps the server's previously discovered tools, prompts, and resources until a later refresh succeeds.

#### Notification streams on the v2 runtime

Claude Code receives `list_changed` notifications from a server on [protocol revision 2026-07-28](#mcp-client-runtimes) over a stream it holds open. When the stream closes, Claude Code reopens it. If the stream keeps closing, Claude Code can wait about six hours before the next try, or stop trying for that connection.

Until the stream reopens, Claude Code keeps the tools, prompts, and resources it last fetched from the server. To pick up changes sooner, reconnect the server from `/mcp`.

### Automatic reconnection

Claude Code reconnects a remote server that drops mid-session and retries an HTTP or SSE server's first connection after a transient error. For a stdio server, see [Stdio servers that exit or fail to start](#stdio-servers-that-exit-or-fail-to-start).

#### Mid-session drops of a remote server

Claude Code first tries to reconnect a dropped remote server up to five times:

* **In an interactive session**: `/mcp` shows the server as pending while Claude Code reconnects. After five failed attempts, Claude Code marks the server as failed, or as needing authentication if you have to authorize it again. Reconnect a failed server from `/mcp`.

  If `/mcp` shows the failed server as `retrying`, you can wait. Claude Code can keep retrying for up to about a day. To stop the retries, [disable the server for the project](#disable-a-server-without-removing-it) from `/mcp`.
* **In [`claude -p`](/docs/en/headless) runs and [Agent SDK](/docs/en/agent-sdk/overview) sessions**: if all five attempts fail, Claude continues without the server's tools until the server reconnects.

  If the last attempt fails with a transient error, such as a timeout, Claude Code can keep retrying an HTTP or SSE server for up to about a day.

  If the server [needs you to sign in again](#authenticate-with-remote-mcp-servers) and `claude mcp list` shows the server, run [`claude mcp login <name>`](#authenticate-from-the-command-line) in your shell before you retry the connection. To retry it yourself, start the `claude -p` run again, or [reconnect the server](/docs/en/agent-sdk/mcp#error-handling) from your Agent SDK code.
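
For a `claude -p` run, the sign-in and retry steps can be sketched as one shell function. The `login_and_rerun` name is hypothetical, and the check assumes `claude mcp list` prints the server's name as plain text.

```bash theme={null}
# Hypothetical helper: sign in to a listed server, then start the run again.
login_and_rerun() {
  name="$1"
  prompt="$2"
  # Assumption: the server's name appears verbatim in the list output.
  if ! claude mcp list | grep -F -- "$name" >/dev/null; then
    echo "claude mcp list doesn't show $name" >&2
    return 1
  fi
  # Stop here if the sign-in fails, so the run doesn't start without the tools.
  claude mcp login "$name" || return 1
  claude -p "$prompt"
}
```

For example, `login_and_rerun my-server "Summarize open issues"`, where `my-server` stands in for your server's name.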

#### Failed first connections

When an HTTP or SSE server's first connection fails with a transient error, such as a 5xx response, a refused connection, or a timeout, Claude Code retries up to three times. If the connection still fails, Claude Code marks the server as failed.

Those retries don't apply in these cases:

* A stdio server's first connection. To try it again, see [Stdio servers that exit or fail to start](#stdio-servers-that-exit-or-fail-to-start)
* A WebSocket server's first connection. To try it again in an interactive terminal session, select **Reconnect** from the server's menu in `/mcp`
* An authentication or not-found error, because it requires a configuration change to resolve. When a [`headersHelper`](#use-dynamic-headers-for-custom-authentication) is the server's only source of the `Authorization` header, Claude Code retries an authentication error anyway, because it re-runs the helper on each attempt and can pick up a fresh credential
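
These rules can be summarized as a small decision function. It is a sketch of the behavior described here, not Claude Code's implementation, and the function name and argument labels are hypothetical.

```bash theme={null}
# Hypothetical model of the first-connection retry rules.
# $1: transport (http, sse, stdio, websocket)
# $2: error kind (transient, auth, not-found)
# $3: "helper-only" when a headersHelper is the only source of Authorization
retries_first_connection() {
  # Only HTTP and SSE servers get automatic retries.
  case "$1" in
    http|sse) ;;
    *) return 1 ;;
  esac
  case "$2" in
    transient) return 0 ;;
    # A re-run helper can supply a fresh credential, so this case is retried.
    auth) [ "${3:-}" = helper-only ] ;;
    *) return 1 ;;
  esac
}

retries_first_connection http auth helper-only && echo "retried"
# retried
```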

If a server times out while starting, raise [`MCP_TIMEOUT`](/docs/en/env-vars), which takes a value in milliseconds. For example, `MCP_TIMEOUT=120000 claude` allows two minutes.

#### Stdio servers that exit or fail to start

If a stdio server exits mid-session or fails its first connection, the way to start it again depends on how you run Claude Code:

* **In an interactive session**: Claude Code marks the server as failed. To start it again, select **Reconnect** from the server's menu in `/mcp`.
* **After an exit in a `claude -p` run or an Agent SDK session**: Claude Code starts the server again the next time Claude calls one of the server's tools.
* **After a failed first connection in a `claude -p` run**: Claude continues without the server's tools. To retry the connection, start the run again. When a plugin provides the server, new runs skip the connection for 15 minutes after a failure, so wait that long first or [retry sooner](/docs/en/errors#skipping-connection-recent-failure-cached).
* **After a failed first connection in an Agent SDK session**: Claude continues without the server's tools. To retry the connection, [reconnect the server](/docs/en/agent-sdk/mcp#error-handling) from your code.

#### Retry failed servers yourself

To retry every server that failed or needs authentication, run `/mcp reconnect all` at the Claude Code prompt in an interactive terminal session. This requires Claude Code v2.1.284 or later.

### Push messages with channels

An MCP server can also push messages directly into your session so Claude can react to external events like CI results, monitoring alerts, or chat messages. See [Channels](/docs/en/channels) to use an officially supported channel, or [Channels reference](/docs/en/channels-reference) to build your own.

On the [v2 runtime](#mcp-client-runtimes) outside [compatibility mode](#compatibility-mode), a channel server that negotiates MCP protocol revision 2026-07-28 can't deliver channel messages, so Claude Code doesn't register it as a channel. To keep a channel server on the earlier handshake, set [`MCP_PROTOCOL_NEGOTIATION`](/docs/en/env-vars) to `legacy`. Claude Code then stops asking your other servers about that revision too.
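
Because the setting affects every server in the session, you might prefer to apply it only to sessions that use a channel. A minimal sketch, with `claude_legacy` as a hypothetical wrapper name:

```bash theme={null}
# Hypothetical wrapper: use the earlier handshake for this session only.
claude_legacy() {
  # The prefix assignment applies to this one command instead of the whole shell.
  MCP_PROTOCOL_NEGOTIATION=legacy claude "$@"
}
```

Run `claude_legacy` with your usual arguments for channel sessions, and plain `claude` for the rest.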

### Subscribe to events from an MCP server

If a connected server offers MCP events, such as a finished build, Claude can subscribe to one and start working when it arrives.

> [!WARNING]
>
> MCP events are in public beta and may change. If you run into problems, [open an issue](https://github.com/anthropics/claude-code/issues).
>
> Subscribe only to events from servers you trust. Among other risks, an event can contain text that other people wrote to steer Claude, an attack known as [prompt injection](/docs/en/security#protect-against-prompt-injection). Claude can act on an event with your current permissions while you're away.

MCP events require Claude Code v2.1.345 or later. To subscribe to events, you also need this setup:

* **Account**: a claude.ai sign-in on a Pro, Max, or Ultra plan
* **Session**: a local, interactive terminal session with [Code Mode](/docs/en/code-mode) off
* **Connection**: no [LLM gateway](/docs/en/llm-gateway), and [feature-flag fetching](/docs/en/env-vars#features-that-need-feature-flag-fetching) on
* **Model**: one that [supports auto mode](/docs/en/permission-modes#eliminate-prompts-with-auto-mode)
* **Server**: an HTTP or stdio server on [protocol revision 2026-07-28](#mcp-client-runtimes) that you add to Claude Code, for example with `claude mcp add` or in `.mcp.json`. [claude.ai connectors](#use-mcp-servers-from-claude-ai) aren't supported yet

Claude can't subscribe in some permission modes, such as [`bypassPermissions`](/docs/en/permission-modes#skip-all-checks-with-bypasspermissions-mode) and [`dontAsk`](/docs/en/permission-modes#allow-only-pre-approved-tools-with-dontask-mode).

To turn events on, start Claude Code from your shell with this variable set:

> [tab] macOS, Linux, WSL
>
> ```bash theme={null}
> CLAUDE_CODE_EXPERIMENTAL_MCP_EVENTS=1 claude
> ```

> [tab] Windows PowerShell
>
> ```powershell theme={null}
> $env:CLAUDE_CODE_EXPERIMENTAL_MCP_EVENTS = "1"
> claude
> ```

Ask Claude which MCP events it can subscribe to. Then name one, such as `Subscribe to build.finished for the main branch`, and approve the permission prompt. If Claude has no tool for events, check the requirements at the start of this section. If you meet them and the tool is still missing, also set `CLAUDE_CODE_EXPERIMENTAL_CODE_MODE` to `0` to keep Code Mode off, and start a new session.
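
On macOS, Linux, or WSL, one way to set both variables for a single session is a small wrapper. The `claude_events` name is hypothetical.

```bash theme={null}
# Hypothetical wrapper: turn MCP events on and keep Code Mode off for one session.
claude_events() {
  CLAUDE_CODE_EXPERIMENTAL_MCP_EVENTS=1 \
  CLAUDE_CODE_EXPERIMENTAL_CODE_MODE=0 \
  claude "$@"
}
```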

To stop a subscription, ask Claude to stop it, or run [`/tasks`](/docs/en/commands#all-commands), select the subscription, and press `x`. Exiting Claude Code or running `/clear` also ends it. Claude stops responding to events after 20 responses without a message from you. To resume, send a message.

### Time limits on MCP tool calls

To limit how long an MCP tool call can run, set a value in milliseconds:

* **Per server**: add a `timeout` of at least 1000 to that server's configuration entry. It caps the whole call, even while the server reports progress, and overrides `MCP_TOOL_TIMEOUT`
* **Across servers**: set [`MCP_TOOL_TIMEOUT`](/docs/en/env-vars). If the variable is unset, the limit is about 28 hours
* **Idle calls**: set [`CLAUDE_CODE_MCP_TOOL_IDLE_TIMEOUT`](/docs/en/env-vars), or use `0` for no idle limit. By default, a call with no response or progress fails after 30 minutes on stdio servers and five minutes on HTTP, SSE, WebSocket, and [claude.ai connector](#use-mcp-servers-from-claude-ai) servers. If you set a longer `timeout` on a server, its calls can stay idle that long. IDE and SDK in-process servers have no idle limit

To give an HTTP, SSE, or claude.ai connector server more than the default 60 seconds to start responding to each request, set [`MCP_TIMEOUT`](/docs/en/env-vars) or the server's `timeout` field above `60000`.
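
This sketch combines a per-server limit with a limit across servers. The `reports` server, its URL, and the helper names are hypothetical, and it assumes the `.mcp.json` layout with a top-level `mcpServers` object.

```bash theme={null}
# Hypothetical helper: all of these limits are in milliseconds.
minutes_to_ms() { echo $(( $1 * 60 * 1000 )); }

# Print an .mcp.json entry that caps each call to one server at 10 minutes.
# The server name and URL are placeholders.
print_server_entry() {
  cat <<EOF
{
  "mcpServers": {
    "reports": {
      "type": "http",
      "url": "https://mcp.example.com/mcp",
      "timeout": $(minutes_to_ms 10)
    }
  }
}
EOF
}

# Hypothetical wrapper: cap calls to servers without their own timeout at 30 minutes.
claude_with_limit() {
  MCP_TOOL_TIMEOUT=$(minutes_to_ms 30) claude "$@"
}

print_server_entry
```

By the rules above, the `timeout` of `600000` overrides `MCP_TOOL_TIMEOUT` for `reports`, lets its calls stay idle longer than the five-minute default, and gives it more than 60 seconds to start responding.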

### Automatic backgrounding of long tool calls

An MCP tool call in the main conversation that runs past two minutes moves to a background task. Claude keeps working and gets the result when the call ends. In [Code Mode](/docs/en/code-mode), a call from code waits up to ten minutes before it becomes a background task, so that the code can get the result.

To follow or stop the task, run [`/tasks`](/docs/en/commands#all-commands). If you stop it, Claude doesn't get the result, and the server may still finish the work. The task ends when you exit the session. [MCP tasks](#mcp-tasks-that-run-on-the-server) on a remote server keep running.

You can change or turn off automatic backgrounding with these environment variables:

* **Change the threshold**: set [`CLAUDE_CODE_MCP_AUTO_BACKGROUND_MS`](/docs/en/env-vars) in milliseconds. If you lower it, calls from code in Code Mode still wait up to ten minutes
* **Turn it off**: set that variable to `0`
* **Turn it off along with [background commands](/docs/en/tools-reference#background-commands)**: set [`CLAUDE_CODE_DISABLE_BACKGROUND_TASKS`](/docs/en/env-vars) to `1`

These calls don't move to the background:

* Calls from [subagents](/docs/en/sub-agents), except an [MCP task in the cloud](#mcp-tasks-in-the-cloud)
* Calls to IDE servers
* Calls in [non-interactive mode](/docs/en/headless), unless `CLAUDE_AUTO_BACKGROUND_TASKS` is set to `1`
* Calls with an open [elicitation dialog](#respond-to-mcp-elicitation-requests), until you close it
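
The backgrounding variables can be compared side by side in one wrapper. This is a sketch: the `claude_bg` name, the mode labels, and the five-minute threshold are illustrative choices.

```bash theme={null}
# Hypothetical wrapper: pick a backgrounding behavior for one session.
claude_bg() {
  mode="$1"
  shift
  case "$mode" in
    # Background MCP calls after five minutes instead of two (illustrative value).
    later) CLAUDE_CODE_MCP_AUTO_BACKGROUND_MS=300000 claude "$@" ;;
    # Turn off automatic backgrounding of MCP calls.
    off) CLAUDE_CODE_MCP_AUTO_BACKGROUND_MS=0 claude "$@" ;;
    # Turn it off along with background commands.
    all-off) CLAUDE_CODE_DISABLE_BACKGROUND_TASKS=1 claude "$@" ;;
    # Opt in to backgrounding for a non-interactive run.
    headless) CLAUDE_AUTO_BACKGROUND_TASKS=1 claude -p "$@" ;;
    *) echo "unknown mode: $mode" >&2; return 1 ;;
  esac
}
```

For example, `claude_bg headless "Export the report"` starts a `claude -p` run whose long calls can move to the background.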

### MCP tasks that run on the server

An MCP task is a long job, such as a report export or a build, that an MCP server runs itself using the [MCP tasks extension](https://modelcontextprotocol.io/extensions/tasks/overview). In the main conversation, Claude's tool call returns once the server accepts the job, so Claude keeps working unless you [make Claude wait](#make-claude-wait-for-the-result-of-an-mcp-task).

Meanwhile, the footer shows a count such as `1 MCP task`, and Claude Code follows the task by checking its status.

> [!NOTE]
>
> MCP tasks require Claude Code v2.1.304 or later. [What a call needs to become an MCP task](#requirements-for-mcp-tasks) lists the sessions and servers that get them.

#### Stop an MCP task or get its result

To stop a running task, select it in [`/tasks`](/docs/en/commands#all-commands) and press `x`, or ask Claude to stop it. Claude Code permanently stops following the task and asks the server to cancel it, though the server may still finish it. If the server is disconnected, reconnect it from `/mcp` first so Claude Code can send the cancel request.

When the task ends, a line such as this one appears in the transcript:

```text theme={null}
MCP task <server task id> (<server>/<tool>) completed.
```

Ask Claude for the result. When a [subagent's call](#requirements-for-mcp-tasks) becomes a task in a terminal session, the subagent waits for the result.

#### Answer a question from an MCP task

A running task can open an [elicitation dialog](#respond-to-mcp-elicitation-requests) to ask you for input. If `/tasks` is open, close it to see the dialog.

Unless you've set Claude to [wait for the result](#make-claude-wait-for-the-result-of-an-mcp-task), press `Esc` in the dialog to answer later. To reopen the question, run `/tasks`, open the task's details, and press `Enter`. Answering later requires Claude Code v2.1.324 or later.

Outside an interactive terminal session, you might not be able to answer, and some sessions cancel the task instead:

* **[`claude -p`](/docs/en/headless) runs and Agent SDK sessions**: Claude Code asks the server to cancel the task, without running your [`Elicitation` hooks](/docs/en/hooks#elicitation) or calling the Agent SDK's `onElicitation` callback
* **VS Code and local desktop app sessions**: see [MCP tasks in VS Code and the desktop app](#mcp-tasks-in-vs-code-and-desktop)
* **Cloud sessions and claude.ai chats**: see [Answer an MCP task's question in the cloud](#mcp-task-questions-in-the-cloud)

#### Exit, clear, or resume while an MCP task runs

This table shows what happens to a running task when you leave, background, or return to a session:

| Situation | What happens to the task | What you can do |
| - | - | - |
| You run `/clear` or `/branch`, or `/resume` another session that isn't [running in the background](/docs/en/sessions#resume-a-running-background-session) | While Claude Code stays open, the result arrives in your current conversation | After an exit, use `claude --resume` to return to the session the task started in |
| You exit Claude Code without backgrounding the session | A remote server's task keeps running | Stop it in `/tasks` first, or resume the same session later |
| You [background the session](/docs/en/agent-view#send-the-session-to-the-background) and haven't [made Claude wait](#make-claude-wait-for-the-result-of-an-mcp-task) | A task started in the current main conversation moves to the background session if its server is remote, with no `headers` or [`headersHelper`](#use-dynamic-headers-for-custom-authentication) configured. Requires Claude Code v2.1.330 or later | If the task moved, [attach to the background session](/docs/en/agent-view#attach-to-a-session) and ask Claude for the result |
| You use `claude --resume`, `claude --continue`, or `/resume` to return interactively to the session that has the task, and that session isn't running in the background | Once the server connects, Claude Code follows the task again. Claude gets the result if the task finished in the meantime and the server still knows it | Keep the server's name and connection settings unchanged |
| You start a new session, use `--fork-session`, or resume in a one-shot `claude -p "<prompt>"` run | That session or run doesn't follow the task | Attach to the session that has the task, or resume that session interactively or with `--input-format stream-json` |

If an MCP task runs on a stdio server, let it finish or stop it in `/tasks` before you exit, unless the server's documentation says tasks continue after it stops. A stdio server's process stops when Claude Code exits.

#### What a call needs to become an MCP task

For the cloud, see [MCP tasks in cloud sessions and claude.ai chats](#mcp-tasks-in-the-cloud). Elsewhere, a tool call can become an MCP task only when it meets all of these conditions, and the server still decides on each call whether to start one:

* The server supports tasks and is an HTTP, stdio, or claude.ai connector server connected on [protocol revision 2026-07-28](#mcp-client-runtimes)
* Anthropic has turned MCP tasks on for your kind of session:
  * Terminal CLI sessions, [Agent SDK](/docs/en/agent-sdk/overview) sessions, and [GitHub Actions](/docs/en/github-actions) runs have them on v2.1.304 or later
  * For the VS Code extension and local sessions in the desktop app, see [MCP tasks in VS Code and the desktop app](#mcp-tasks-in-vs-code-and-desktop)
* If [feature-flag fetching is off](/docs/en/env-vars#features-that-need-feature-flag-fetching), for example on Amazon Bedrock or with telemetry turned off, you need an interactive terminal session on Claude Code v2.1.317 or later
* The call comes from one of these:
  * The main conversation
  * A non-[fork](/docs/en/sub-agents#fork-the-current-conversation) [subagent](/docs/en/sub-agents) that the main conversation started, in an interactive terminal session that [fetches feature flags](/docs/en/env-vars#features-that-need-feature-flag-fetching), on v2.1.331 or later. The server can't be one [defined in the subagent's own file](/docs/en/sub-agents#scope-mcp-servers-to-a-subagent)
* The session is interactive, or it is an [Agent SDK](/docs/en/agent-sdk/overview) session or a `claude -p` run reading `--input-format stream-json` where:
  * [`CLAUDE_AUTO_BACKGROUND_TASKS`](/docs/en/env-vars) is `1`
  * `CLAUDE_CODE_DISABLE_MCP_TASK_BACKGROUND` isn't `1`
  * `CLAUDE_CODE_MCP_AUTO_BACKGROUND_MS` isn't `0`

To get a task's result in an Agent SDK or stream-json session, keep the session's input open [until the task ends](/docs/en/headless#mcp-work-when-a-non-interactive-run-ends).
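
For a stream-json run, you can check the three variables before you start. This is a sketch: the helper names are hypothetical, it reads only the shell environment and not `settings.json`, and pairing the input format with `--output-format stream-json --verbose` is an assumption to confirm against `claude --help`.

```bash theme={null}
# Hypothetical check: succeeds when the shell environment meets the three conditions.
env_allows_mcp_tasks() {
  [ "${CLAUDE_AUTO_BACKGROUND_TASKS:-}" = 1 ] &&
    [ "${CLAUDE_CODE_DISABLE_MCP_TASK_BACKGROUND:-}" != 1 ] &&
    [ "${CLAUDE_CODE_MCP_AUTO_BACKGROUND_MS:-}" != 0 ]
}

# Hypothetical launcher: reads stream-json messages from this function's stdin.
run_stream_json() {
  if ! env_allows_mcp_tasks; then
    echo "These environment variables prevent MCP tasks" >&2
    return 1
  fi
  # Assumption: the output flags are needed alongside --input-format stream-json.
  claude -p --input-format stream-json --output-format stream-json --verbose
}
```

Run `export CLAUDE_AUTO_BACKGROUND_TASKS=1` first so the `claude` process inherits the variable, and feed `run_stream_json` from a process that keeps the pipe open until the task ends.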

#### MCP tasks in VS Code and the desktop app

MCP tasks can work in the [VS Code extension](/docs/en/vs-code) and in local [desktop app](/docs/en/desktop) sessions. In both, you need Claude Code v2.1.331 or later and a session that [fetches feature flags](/docs/en/env-vars#features-that-need-feature-flag-fetching). For a [claude.ai connector](#use-mcp-servers-from-claude-ai) in the desktop app, you also need [Claude Desktop v18.57950.2 or later](/docs/en/desktop#check-your-version).

If a claude.ai connector's task asks a question in a local desktop app session, answer on the card that appears. If that session can't show the question at all, the app asks the connector's server to cancel the task.

Use a terminal session in these cases:

* **Server from `claude_desktop_config.json`**: it doesn't get tasks, so [add it to the CLI](#installing-mcp-servers) first
* **Task that asks questions, except a claude.ai connector's task in the desktop app**: unless you set an [`Elicitation` hook](/docs/en/hooks#elicitation) that accepts the request, Claude Code asks the server to cancel the task if you decline or if no form or prompt opens. You can answer without a terminal in these cases:
  * **VS Code**: a form can open on Claude Code v2.1.346 or later
  * **Desktop app**: a prompt can open if the task asks while Claude is still replying to your message

Once the server accepts the job, you can see or stop the task in VS Code's [`/tasks`](/docs/en/vs-code-guide#monitor-background-processes) or the desktop app's [**Background tasks** pane](/docs/en/desktop#watch-background-tasks). If no row appears while Claude waits on the call, or the tool fails, check these causes:

* **`CLAUDE_CODE_MCP_AUTO_BACKGROUND_MS` set to `0` or `CLAUDE_CODE_DISABLE_MCP_TASK_BACKGROUND` set to `1`**: remove the variable, for example from `env` in [`settings.json`](/docs/en/settings), and start a new session
* **Claude Code earlier than v2.1.331**: check the version in [VS Code](/docs/en/vs-code-troubleshooting#a-button-or-command-is-missing) or the [desktop app](/docs/en/desktop#claude-code-version-in-the-code-tab), then update the extension or app and start a new session. If the latest update still carries an earlier version, use a terminal session until an update brings v2.1.331 or later
* **First session after an update**: MCP tasks [can be missing in that session](/docs/en/env-vars#first-session-after-an-install-or-upgrade), so start another one
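
To look for the first cause, you can search a settings file for either value. A minimal sketch, assuming each `env` entry is a quoted string on the same line as its key. The `find_task_blockers` name is hypothetical.

```bash theme={null}
# Hypothetical helper: print settings lines that set either variable to its blocking value.
# Assumes values are quoted strings on the same line as the key.
find_task_blockers() {
  grep -nE \
    -e '"CLAUDE_CODE_MCP_AUTO_BACKGROUND_MS"[[:space:]]*:[[:space:]]*"0"' \
    -e '"CLAUDE_CODE_DISABLE_MCP_TASK_BACKGROUND"[[:space:]]*:[[:space:]]*"1"' \
    "$@"
}
```

Pass each settings file that applies to the session, for example `find_task_blockers ~/.claude/settings.json`. No output means that file doesn't set either value, but the variable can still come from another settings file or the environment.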

If the call still doesn't become a task after these checks, use a terminal session. If it doesn't become one there either, see [What a call needs to become an MCP task](#requirements-for-mcp-tasks).

#### MCP tasks in cloud sessions and claude.ai chats

MCP tasks work in the cloud with [claude.ai connectors](#use-mcp-servers-from-claude-ai) that support them on [protocol revision 2026-07-28](#mcp-client-runtimes). Tool calls can become tasks in these places:

* [Cloud sessions](/docs/en/claude-code-on-the-web) you start yourself in Anthropic-hosted environments
* Claude Code's [cloud scheduled tasks](/docs/en/routines) that you create yourself and run in Anthropic-hosted environments
* New sessions that you start with the **Cowork** option in the message box and that [run in the cloud](https://support.claude.com/en/articles/15811196-what-to-expect-with-claude-cowork-in-the-cloud)
* New chats in the [unified Claude experience](https://support.claude.com/en/articles/16761823-claude-cowork-and-chat-are-one-claude) on Pro, Max, Ultra, Team, and Enterprise plans

Not every existing chat supports tasks. If a tool that works only as a task fails in a chat or Cowork session, start a new one. If the tool also fails there, run it from a terminal session.

Only some accounts get MCP tasks in these other places:

* New chats in the unified Claude experience on the Free plan
* [Recurring work that you schedule](https://support.claude.com/en/articles/13854387-schedule-recurring-tasks-in-cowork) from a chat or from Cowork

No setting turns MCP tasks on for your account. If a tool that works only as a task fails in one of those places, run it from a terminal session on a paid plan.

In cloud sessions, servers from `.mcp.json` or a plugin get no tasks, so a tool that works only as a task returns the server's error. Add a remote server as a connector instead.

Don't expect calls to become tasks in cases such as these. Run a tool that needs tasks from a terminal session instead:

* Claude Code's cloud scheduled tasks in [self-hosted environments](/docs/en/self-hosted-environments)
* Chats and Cowork sessions in organizations with [HIPAA](/docs/en/hipaa-setup) or [zero data retention](/docs/en/zero-data-retention) enabled

In cloud sessions and chats that have tasks, a [subagent](/docs/en/sub-agents)'s call can become a task too. This needs a subagent that the main conversation started and that isn't a [fork](/docs/en/sub-agents#fork-the-current-conversation). The subagent gets the result if the task ends within two minutes. For a longer task, [the result](#mcp-task-results-in-the-cloud) goes to the main conversation.

#### Answer an MCP task's question in the cloud

When a task asks you a question in a cloud session or claude.ai chat, select **Allow** if a permission prompt appears, then answer in the form that opens. If the prompt is denied or the form closes before you answer, the task keeps waiting, so ask Claude to show the question again.

You can't answer in sessions started with the **Cowork** option, in Claude Code's [cloud scheduled tasks](/docs/en/routines), or in recurring work that you schedule from a chat or from Cowork. If Claude reports in any session or chat that the question cancelled the MCP task, start the task again from an interactive terminal session.

#### Check or stop an MCP task in the cloud

To check on or stop a running MCP task, ask Claude in the cloud session or claude.ai chat that started it, for example `stop the export task`. In a claude.ai chat on a computer, you can also hover over the tool call that started the task and select **Stop** if it appears.

The server may still finish the job after either kind of stop, so ask Claude to check the task afterward. If the job still runs, look for a way to cancel it in the server's other tools or in the service that runs it.

#### Get an MCP task's result in the cloud

If a task's result hasn't arrived in a cloud session or chat, send a message so Claude Code checks the task again. You can leave while a task runs. When it completes or fails, Claude usually picks up the result unprompted, even in a session that stopped for inactivity.

If Claude reports a problem with the task, take the matching step:

* **The task was cancelled because it asked you a question**: you [can't answer](#mcp-task-questions-in-the-cloud) in that session or chat, so start the task again from an interactive terminal session
* **Tracking stopped after failed status checks**: the job can still be running, so ask Claude to check it again. If no result follows, ask Claude to find the outcome with the server's other tools
* **The server no longer knows the task**: the result may be lost, so ask Claude to find the outcome with the server's other tools before you run the job again
* **The task reached the seven-day tracking limit**: the job can still be running. In a cloud session, ask Claude to check it again. In a chat, ask Claude to find the outcome with the server's other tools

#### Status messages on an MCP task

These messages appear in a task's `/tasks` entry or its closing transcript line when Claude Code can't reach the server or the task. While one shows in `/tasks`, the job may still be running, and Claude Code keeps checking. The `300s` and configuration messages stay on the entry even after Claude Code regains contact.

| Message | What you can do |
| - | - |
| `reconnecting…` | If it remains, reconnect from `/mcp` |
| `server '<name>' did not reconnect within 300s` | Reconnect from `/mcp` |
| `needs a sign-in to <server>` or `server '<name>' asked for a sign-in, and none was accepted within 300s` | Sign in from `/mcp` |
| `status requests come back with errors; retrying…` or `the server rejected this task's id; asking again…` | Wait while Claude Code retries |
| `status requests to server '<name>' came back with errors, and none succeeded in 300s` | Check the server's health or logs |
| `server '<name>' is not configured in this session; the task may still be running on it` | If a claude.ai connector is still loading, wait for it. Otherwise, restore the server under the same name, then resume the session again |
| A message beginning `server '<name>' was reconfigured to a different transport since this task was created` | Restore the earlier connection settings, such as the URL, command, args, env, headers, or timeout, then resume the session again |
| A transcript line ending `outcome unknown.` | Claude Code stopped following the task, and a second call may repeat the work. Before calling the tool again, find out from the server what was done, for example by asking Claude to use the server's other tools |

#### Time limits on MCP tasks

Outside [cloud sessions and claude.ai chats](#mcp-task-results-in-the-cloud), a task in the background has no Claude Code time limit by default. The [tool call time limits](#time-limits-on-mcp-tool-calls), including the wall-clock limit and the idle timeout, apply until the server answers the call with the task. If you [make Claude wait](#make-claude-wait-for-the-result-of-an-mcp-task), they apply for the whole task. Answered status checks count as activity for the idle timeout.

#### Make Claude wait for the result of an MCP task

To make Claude wait for a task's result in an interactive terminal session, set one of two environment variables, for example in the `env` block of [`settings.json`](/docs/en/settings):

* **[`CLAUDE_CODE_MCP_AUTO_BACKGROUND_MS`](/docs/en/env-vars) set to `0`**: Claude waits for every MCP tool call until the call ends
* **[`CLAUDE_CODE_DISABLE_MCP_TASK_BACKGROUND`](/docs/en/env-vars) set to `1`**: Claude waits for a task's result. While [automatic backgrounding](#automatic-backgrounding-of-long-tool-calls) is on, the call moves to a background task after two minutes by default. Stay in the session until the call ends, because you lose its result when you exit or background the session

While Claude waits, pressing `Esc` or reaching the [wall-clock limit or idle timeout](#time-limits-on-mcp-tasks) ends the call, and Claude Code asks the server to cancel the task.

This example makes Claude wait for every MCP tool call:

```json settings.json theme={null}
{
  "env": {
    "CLAUDE_CODE_MCP_AUTO_BACKGROUND_MS": "0"
  }
}
```
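
To use the second variable for one session instead, you can set it from your shell. This sketch also raises the backgrounding threshold so Claude waits longer than the default two minutes. The `claude_wait_for_tasks` name and the ten-minute value are illustrative.

```bash theme={null}
# Hypothetical wrapper: wait for task results in this session only.
claude_wait_for_tasks() {
  # 600000 ms (ten minutes) is an illustrative backgrounding threshold.
  CLAUDE_CODE_DISABLE_MCP_TASK_BACKGROUND=1 \
  CLAUDE_CODE_MCP_AUTO_BACKGROUND_MS=600000 \
  claude "$@"
}
```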

### MCP tasks for server authors

If you build an MCP server, you can answer a long-running `tools/call` with a task. The [MCP tasks extension](https://modelcontextprotocol.io/extensions/tasks/overview) defines the messages you send. On a [protocol revision 2026-07-28](#mcp-client-runtimes) connection, each request carries Claude Code's client capabilities at `params._meta["io.modelcontextprotocol/clientCapabilities"]`, with `"io.modelcontextprotocol/tasks": {}` under `extensions`. A `tools/call` request that [can't become a task](#requirements-for-mcp-tasks) omits that extension.

If a tool's `tools/list` entry names an [MCP App](https://claude.com/docs/connectors/building/mcp-apps/getting-started) view for all clients, calls from a claude.ai chat's main conversation omit the extension too. To answer those calls, finish the work and return the tool's output in the `tools/call` response.
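
This sketch shows where the extension sits in a request and one way to test for it. The tool name, arguments, and helper names are hypothetical, real requests likely carry more fields, and the check assumes `jq` is installed.

```bash theme={null}
# Print a trimmed, hypothetical tools/call request that carries the extension.
sample_request() {
  cat <<'EOF'
{
  "jsonrpc": "2.0",
  "id": 1,
  "method": "tools/call",
  "params": {
    "name": "run_build",
    "arguments": { "branch": "main" },
    "_meta": {
      "io.modelcontextprotocol/clientCapabilities": {
        "extensions": { "io.modelcontextprotocol/tasks": {} }
      }
    }
  }
}
EOF
}

# Hypothetical check (needs jq): reads a request on stdin and succeeds
# only when the tasks extension key is present.
can_answer_with_task() {
  jq -e '.params._meta["io.modelcontextprotocol/clientCapabilities"].extensions // {}
         | has("io.modelcontextprotocol/tasks")' >/dev/null
}
```

Try it with `sample_request | can_answer_with_task && echo task`. The check tests for the key rather than its value, because the value is an empty object. Run it on every request, since the extension can be present on one call and absent on the next.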

#### Answer the call with a task

Answer with a task only when the request carries the extension. Otherwise, the call fails with the tool error `Unsupported result type 'task' for tools/call`. The call fails the same way if your answer has no `taskId` or no valid `status`. The task object is the JSON-RPC `result` of your `tools/call` response and needs no `content` array. This example includes the optional `statusMessage` and `pollIntervalMs` fields:

```json theme={null}
{
  "resultType": "task",
  "taskId": "build-7f3a9c2e",
  "status": "working",
  "statusMessage": "Compiling, 40 of 212 files done",
  "createdAt": "2026-10-22T14:03:07Z",
  "lastUpdatedAt": "2026-10-22T14:03:07Z",
  "ttlMs": null,
  "pollIntervalMs": 10000
}
```

| Field | How Claude Code handles it |
| - | - |
| `resultType` | Set it to `"task"` to mark the reply as a task. Without it, Claude Code reads the reply as a plain result |
| `taskId` | Required. At most 1,024 printable ASCII characters with no spaces, or the call fails with a tool error beginning `MCP server "<name>" returned a malformed task handle for tool "<tool>"`. Keep the ID answerable across connections, because after a resume Claude Code asks about it on a new connection |
| `status` | Required. One of `working`, `input_required`, `completed`, `failed`, or `cancelled`. Another value gives the `Unsupported result type` error |
| `createdAt`, `lastUpdatedAt`, `ttlMs` | Required by the tasks extension, and `ttlMs` may be `null`. Claude Code doesn't drop a task because its `ttlMs` has passed |
| `pollIntervalMs` | Optional. Milliseconds between `tasks/get` requests, read again from each `tasks/get` response. Outside the cloud, Claude Code clamps the value to between 250 and 30000, and uses 2000 when the field is absent or `null`. For the cloud, see [Choose a time to live and a poll interval](#choose-a-time-to-live-and-a-poll-interval) |
| `statusMessage` | Optional. `/tasks` shows the value from your latest `tasks/get` response, not this first one, and a response that omits the field clears it. A [status message from Claude Code](#status-messages-on-an-mcp-task) can take its place |

Claude Code accepts a task answer that omits `createdAt`, `lastUpdatedAt`, or `ttlMs`, or that sets `pollIntervalMs` to `null`. Before v2.1.317, the call failed with the `Unsupported result type` error instead. To work with those versions too, send the three fields that the tasks extension requires, and send `pollIntervalMs` as a number or not at all.

Before v2.1.332, the `taskId` limit was 128 characters. To work with those versions too, keep your IDs to 128 characters or fewer.
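
The `taskId` and `pollIntervalMs` rules can be sketched as two checks. They model the limits described here rather than Claude Code's own code, and both helper names are hypothetical.

```bash theme={null}
# Hypothetical check: non-empty, printable ASCII without spaces, within a length limit.
# $2 defaults to 128 so the ID also works before v2.1.332; pass 1024 for later versions.
valid_task_id() (
  LC_ALL=C  # in the C locale, [:graph:] is printable ASCII without the space
  case "$1" in
    ''|*[![:graph:]]*) exit 1 ;;
  esac
  [ "${#1}" -le "${2:-128}" ]
)

# Hypothetical model of the interval used outside the cloud:
# 2000 when absent or null, otherwise clamped to 250..30000.
effective_poll_ms() {
  ms="${1:-null}"
  if [ "$ms" = null ]; then ms=2000; fi
  if [ "$ms" -lt 250 ]; then ms=250; fi
  if [ "$ms" -gt 30000 ]; then ms=30000; fi
  echo "$ms"
}

valid_task_id build-7f3a9c2e && echo "valid"  # valid
effective_poll_ms 60000                       # 30000
```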

On an HTTP or claude.ai connector server, the task answer has to start within the [per-request timer](#time-limits-on-mcp-tool-calls), so accept the job and answer first, then do the work.
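
A minimal sketch of that order, leaving out the transport: record the task, start the work in the background, and print the task object right away. `STATE_DIR`, `run_job`, and `start_task` are hypothetical names, and `sleep` stands in for the real job.

```bash theme={null}
# Hypothetical state location. A real server needs storage that outlives a connection.
STATE_DIR="${STATE_DIR:-$(mktemp -d)}"

# Placeholder for the long-running work.
run_job() {
  sleep 1
  # Write to a temporary name, then rename, so a reader never sees a partial result.
  echo "Build succeeded" > "$STATE_DIR/$1.tmp"
  mv "$STATE_DIR/$1.tmp" "$STATE_DIR/$1.result"
}

# Accept the job and print the task object without waiting for the work.
start_task() {
  id="build-$(od -An -N4 -tx1 /dev/urandom | tr -d ' \n')"
  now=$(date -u +%Y-%m-%dT%H:%M:%SZ)
  echo "$now" > "$STATE_DIR/$id.created"
  # Redirect the job's output so the caller doesn't wait on it.
  run_job "$id" >/dev/null 2>&1 &
  printf '{"resultType":"task","taskId":"%s","status":"working","createdAt":"%s","lastUpdatedAt":"%s","ttlMs":null}\n' \
    "$id" "$now" "$now"
}
```

Keeping the state outside the request handler is what lets a later connection answer questions about the same ID.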

#### Report status, results, and questions

Right after the task answer, Claude Code sends `tasks/get` with `{ "taskId": ... }`, then repeats it once per [poll interval](#choose-a-time-to-live-and-a-poll-interval). The tasks extension requires your response to carry `"resultType": "complete"` along with `taskId`, `status`, `createdAt`, `lastUpdatedAt`, and `ttlMs`. `ttlMs` may be `null`, and `statusMessage` and `pollIntervalMs` are optional.

This example reports the build as done:

```json theme={null}
{
  "resultType": "complete",
  "taskId": "build-7f3a9c2e",
  "status": "completed",
  "createdAt": "2026-10-22T14:03:07Z",
  "lastUpdatedAt": "2026-10-22T14:09:41Z",
  "ttlMs": null,
  "result": {
    "content": [{ "type": "text", "text": "Build succeeded: 212 files, 0 warnings" }]
  }
}
```

| Status, method, or response | How Claude Code handles it |
| - | - |
| `working` | Keeps polling |
| `completed` | Gives Claude the normal `tools/call` result in the top-level `result` object. `isError: true` in it is reported as a failure |
| `failed` | Tells Claude the `message` of the top-level `error` object `{ code, message, data }`, which the tasks extension requires on a failed task. Without that `message`, Claude gets `statusMessage` instead, or else `Task failed` |
| `cancelled` | Tells Claude `statusMessage`, or else `Task was cancelled by the server` |
| `input_required` | Reads `inputRequests`, an object that maps a key you choose to `{ method, params }`. Claude Code answers each key once through `tasks/update` with `{ taskId, inputResponses }`, where `inputResponses` maps the same key to that request's result. Keys beyond 16 per task are ignored |
| Methods in `inputRequests` | `elicitation/create` reaches a person in interactive terminal sessions. For the cloud, see [where a person can answer](#mcp-task-questions-in-the-cloud). `roots/list` is served outside the cloud. Don't depend on it in [cloud sessions and claude.ai chats](#mcp-tasks-in-the-cloud). When Claude Code can't serve a request, it asks the server to cancel the task |
| Another `status` value | Claude Code asks the server to cancel the task and reports it to Claude as failed |
| JSON-RPC error `-32602` | Read as an unknown task ID. For a task in the background outside the cloud, Claude Code keeps asking for up to five minutes, then reports the outcome to Claude as unknown. In cloud sessions and claude.ai chats, expect about five minutes of retries too, then a report that [the server no longer knows the task](#mcp-task-results-in-the-cloud) |
| `tasks/cancel` | Sent, for example, when Claude or the person stops the task while the server is connected. Not sent on exit |
| `tasks/result`, `tasks/list`, `notifications/tasks` | Not used, so put the outcome in your `tasks/get` responses |
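
The `failed` and `input_required` rows are easier to follow with payloads in front of you. This sketch prints one of each, plus the `tasks/update` params that would answer the question. The function names, the `confirm-deploy` key, the error code and text, and the schema are hypothetical, and the `elicitation/create` shapes (`message`, `requestedSchema`, `action`, `content`) assume the MCP elicitation format.

```bash
# Hypothetical tasks/get result for a failed task. Claude is told error.message.
failed_response() {
  cat <<'EOF'
{
  "resultType": "complete",
  "taskId": "build-7f3a9c2e",
  "status": "failed",
  "createdAt": "2026-10-22T14:03:07Z",
  "lastUpdatedAt": "2026-10-22T14:05:12Z",
  "ttlMs": null,
  "error": { "code": -32603, "message": "Build failed at the link step", "data": { "step": "link" } }
}
EOF
}

# Hypothetical tasks/get result that asks one question under a key the server chose.
# The params assume the MCP elicitation format.
input_required_response() {
  cat <<'EOF'
{
  "resultType": "complete",
  "taskId": "build-7f3a9c2e",
  "status": "input_required",
  "createdAt": "2026-10-22T14:03:07Z",
  "lastUpdatedAt": "2026-10-22T14:06:30Z",
  "ttlMs": null,
  "inputRequests": {
    "confirm-deploy": {
      "method": "elicitation/create",
      "params": {
        "message": "Deploy this build to staging?",
        "requestedSchema": { "type": "object", "properties": { "deploy": { "type": "boolean" } } }
      }
    }
  }
}
EOF
}

# Hypothetical tasks/update params: the answer comes back under the same key.
update_params() {
  cat <<'EOF'
{
  "taskId": "build-7f3a9c2e",
  "inputResponses": {
    "confirm-deploy": { "action": "accept", "content": { "deploy": true } }
  }
}
EOF
}

failed_response
input_required_response
update_params
```

Because each key is answered once, a second question in the same task would need a new key.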

#### Choose a time to live and a poll interval

Keep a finished task's result for at least an hour, and longer if you can. A person can exit while a remote server's task runs and [resume the session](#exit-clear-or-resume-while-an-mcp-task-runs) later. Claude then gets the result only if your server still knows the task.

Set `ttlMs` and `pollIntervalMs`, both in milliseconds, in your `tools/call` answer and your `tasks/get` responses:

* **`ttlMs`**: report how long your server keeps the task, counted from the task's creation. Send your longest run time plus the time you keep the result, such as `5400000` for a 30-minute job whose result you keep for one hour. Send `null` if your server keeps tasks with no time limit
* **`pollIntervalMs`**: send 10000 to 30000 for a job that runs longer than a minute, so your server answers fewer status checks. For a shorter job, send 2000 so Claude gets the result sooner
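
Both values come down to simple arithmetic. In this sketch, `ttl_ms` and `poll_ms` are hypothetical helpers, and 15000 is one arbitrary choice from the 10000 to 30000 range.

```bash
# Hypothetical helper: ttlMs from the longest run time and the retention time, both in minutes.
ttl_ms() {
  echo $(( ($1 + $2) * 60 * 1000 ))
}

# Hypothetical helper: pollIntervalMs from the expected run time in seconds.
poll_ms() {
  if [ "$1" -gt 60 ]; then
    echo 15000  # assumed pick inside 10000 to 30000, for fewer status checks
  else
    echo 2000   # short job, so the result arrives sooner
  fi
}

ttl_ms 30 60   # 5400000
poll_ms 1800   # 15000
poll_ms 20     # 2000
```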

In [cloud sessions and claude.ai chats](#mcp-tasks-in-the-cloud), status checks can come less often than your `pollIntervalMs` asks, so plan for these intervals:

* **A new task**: expect checks to follow a `pollIntervalMs` from 1000 to 30000. A lower value can be raised to 1000. If you omit the field, expect at most 10 seconds between checks
* **An older task**: allow for checks that slow to every 10 seconds once the task is a minute old, and to every 30 seconds after 10 minutes
* **A value above 30000**: checks can follow it as sent and delay the result, so stay at 30000 or below
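
To estimate how late a result can reach Claude in the cloud, the three cases above can be combined into one planning figure. `cloud_check_gap_ms` is a hypothetical helper, and it returns the longer of the requested interval and the age-based interval as the gap to plan for.

```bash
# Hypothetical helper: gap between status checks to plan for, in ms.
# $1: pollIntervalMs, or "null" when omitted. $2: task age in seconds.
cloud_check_gap_ms() {
  local requested="$1" age_s="$2" gap slowed=0

  if [ "$requested" = "null" ]; then
    gap=10000          # omitted: at most 10 seconds for a new task
  elif [ "$requested" -lt 1000 ]; then
    gap=1000           # low values can be raised to 1000
  else
    gap="$requested"   # includes values above 30000, which can be followed as sent
  fi

  if [ "$age_s" -ge 600 ]; then
    slowed=30000       # after 10 minutes
  elif [ "$age_s" -ge 60 ]; then
    slowed=10000       # after one minute
  fi

  # Plan for the longer of the two intervals.
  if [ "$slowed" -gt "$gap" ]; then echo "$slowed"; else echo "$gap"; fi
}

cloud_check_gap_ms 2000 30    # 2000
cloud_check_gap_ms 2000 120   # 10000
cloud_check_gap_ms 2000 900   # 30000
cloud_check_gap_ms 60000 10   # 60000
```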

### Plugin-provided MCP servers

[Plugins](/docs/en/plugins/overview) can bundle MCP servers that provide tools and integrations when you enable the plugin.

**How plugin MCP servers work**:

* Plugins define MCP servers in `.mcp.json` at the plugin root or inline in `plugin.json`
* When you enable a plugin, Claude Code starts its MCP servers automatically
* Claude Code offers plugin MCP tools alongside manually configured MCP tools
* You add and remove plugin servers by installing or uninstalling the plugin, not with `/mcp` commands. You can still [toggle an installed plugin server off](#disable-a-server-without-removing-it) in `/mcp`, which stops Claude Code from connecting to it without removing the plugin

**Example plugin MCP configuration**:

In `.mcp.json` at plugin root:

```json theme={null}
{
  "mcpServers": {
    "database-tools": {
      "command": "${CLAUDE_PLUGIN_ROOT}/servers/db-server",
      "args": ["--config", "${CLAUDE_PLUGIN_ROOT}/config.json"],
      "env": {
        "DB_URL": "${DB_URL}"
      }
    }
  }
}
```

Or inline in `plugin.json`:

```json theme={null}
{
  "name": "my-plugin",
  "mcpServers": {
    "plugin-api": {
      "command": "${CLAUDE_PLUGIN_ROOT}/servers/api-server",
      "args": ["--port", "8080"]
    }
  }
}
```

**Plugin MCP features**:

* **Automatic lifecycle**: servers connect and disconnect at these points:
  * At session startup, Claude Code connects the servers for enabled plugins automatically. In `/mcp`, a remote (HTTP or SSE) plugin server you've used before can show the [`cached` status](#server-status-detail) instead. When a stdio plugin server's connection failed less than 15 minutes earlier, Claude Code [skips the connection](/docs/en/errors#skipping-connection-recent-failure-cached)
  * If you enable or disable a plugin during a session, Claude Code connects or disconnects its MCP servers when the change applies. [Apply plugin changes without restarting](/docs/en/plugins/cli-reference#reload-plugins) describes when that is. In a session without an interactive terminal, `/reload-plugins` doesn't connect or disconnect plugin MCP servers; those changes take effect in your next session
  * When you reload, Claude Code keeps the live connections of plugin servers whose configuration is unchanged, and does the same when you [replace the session's MCP server list](/docs/en/agent-sdk/typescript#mcpsetserversresult) from the Agent SDK without naming them
  * When you [move the session with `/cd`](/docs/en/permissions#move-the-session-to-another-directory) on v2.1.246 or later, Claude Code connects the servers of plugins the new directory's settings enable. It skips [plugins that need an install](/docs/en/plugins/loading#enabled-in-project-settings-but-not-installed) and disconnects the servers of plugins that are no longer enabled.
  * In [cloud sessions](/docs/en/claude-code-on-the-web), an MCP call to a plugin server that isn't connected yet, such as right after an idle session wakes, starts the server on demand and waits for it to connect
* **Path placeholders**: `${CLAUDE_PLUGIN_ROOT}` resolves to the plugin's installation directory, `${CLAUDE_PLUGIN_DATA}` to its [persistent state](/docs/en/plugins/components#path-variables-and-persistent-data) directory, and `${CLAUDE_PROJECT_DIR}` to the stable project root. Substitution applies to:
  * `stdio` servers: `command`, `args`, `env`
  * `http`, `sse`, and `ws` servers: `url`, `headers`, and `headersHelper`
* **User environment access**: plugin servers get the same environment variables as manually configured servers
* **Multiple transport types**: support for stdio, SSE, HTTP, and WebSocket transports, though transport support may vary by server
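
As a minimal sketch of where each path placeholder can go, this writes a plugin `.mcp.json` with one HTTP server and one stdio server into a temporary directory. The server names, URL, script paths, and `--cache` and `--root` arguments are hypothetical.

```bash
# Stand-in for the plugin root; a real plugin keeps this file in its own directory.
plugin_dir=$(mktemp -d)

# The quoted 'EOF' stops the shell from expanding ${...}, so the placeholders
# stay in the file for Claude Code to substitute. All names below are hypothetical.
cat > "$plugin_dir/.mcp.json" <<'EOF'
{
  "mcpServers": {
    "remote-tools": {
      "type": "http",
      "url": "https://mcp.example.com/mcp",
      "headersHelper": "${CLAUDE_PLUGIN_ROOT}/scripts/get-headers.sh"
    },
    "local-index": {
      "command": "${CLAUDE_PLUGIN_ROOT}/servers/index-server",
      "args": ["--cache", "${CLAUDE_PLUGIN_DATA}/index", "--root", "${CLAUDE_PROJECT_DIR}"]
    }
  }
}
EOF

cat "$plugin_dir/.mcp.json"
```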

Plugin servers appear in `/mcp` with indicators showing they come from plugins.

`claude mcp get` hides the values configured for a plugin's stdio or WebSocket server, because they can carry credentials:

* **stdio server**: it prints `Command: stdio` and each environment variable as `NAME=[REDACTED]`
* **WebSocket server**: it prints `URL: ws` and each header as `<name>: [REDACTED]`, and `claude mcp list` shows `ws` in place of the URL

To see what the plugin configured, [find the plugin on disk](/docs/en/plugins/loading#find-plugins-on-disk) and read its `.mcp.json` or `plugin.json`.

**Plugin MCP tool names**:

Tools from a plugin-bundled MCP server include both the plugin name and the server key in their callable name. The full form is `mcp__plugin_<plugin-name>_<server-name>__<tool-name>`, where any character outside `A-Z`, `a-z`, `0-9`, `_`, and `-` is replaced with `_`. For the `database-tools` server bundled in a plugin named `my-plugin`, a `query` tool is callable as:

```text wrap theme={null}
mcp__plugin_my-plugin_database-tools__query
```

Use this full name when referencing the tool in [permission rules](/docs/en/permissions), a skill's `allowed-tools` list, a [subagent's `tools` field](/docs/en/sub-agents#available-tools), or a [hook matcher](/docs/en/hooks#match-mcp-tools). A hook matcher written against the bare server key, such as `mcp__database-tools__.*`, never fires for a plugin-bundled server.
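
To check a name before you put it in a rule or matcher, you can build it from the naming pattern. `plugin_tool_name`, `check_matcher`, and the `acme.tools` plugin are hypothetical, and `grep -E` stands in for the hook matcher here.

```bash
# Hypothetical helper: callable name from plugin, server, and tool names.
# Characters outside A-Z, a-z, 0-9, _ and - become _.
plugin_tool_name() {
  printf 'mcp__plugin_%s_%s__%s\n' "$1" "$2" "$3" | sed 's/[^A-Za-z0-9_-]/_/g'
}

# Hypothetical helper: grep -E is an assumed stand-in for hook matcher evaluation.
check_matcher() {
  if printf '%s\n' "$2" | grep -Eq "$1"; then echo match; else echo "no match"; fi
}

name=$(plugin_tool_name my-plugin database-tools query)

plugin_tool_name acme.tools db query                                 # mcp__plugin_acme_tools_db__query
check_matcher 'mcp__database-tools__.*' "$name"                      # no match
check_matcher 'mcp__plugin_my-plugin_database-tools__.*' "$name"     # match
```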

The server itself registers under the scoped name `plugin:<plugin-name>:<server-name>`, such as `plugin:my-plugin:database-tools`. Use that name where a configured server name is expected, such as an [`mcp_tool` hook's `server` field](/docs/en/hooks#mcp-tool-hook-fields).

See the [plugin components reference](/docs/en/plugins/components#mcp-servers) for details on bundling MCP servers with plugins.

## MCP installation scopes

MCP servers can be configured at three scopes. The scope you choose controls which projects the server loads in and whether the configuration is shared with your team. Administrators can also deploy or provide servers for every user via [managed configuration](#managed-mcp-configuration).

| Scope | Loads in | Shared with team | Stored in |
| - | - | - | - |
| [Local](#local-scope) | Current project only | No | `~/.claude.json` |
| [Project](#project-scope) | Current project only | Yes, via version control | `.mcp.json` in project root |
| [User](#user-scope) | All your projects | No | `~/.claude.json` |

### Local scope

Local scope is the default. A local-scoped server loads only in the project where you added it and stays private to you. Claude Code stores it in `~/.claude.json` under that project's path. Use local scope for personal development servers, experimental configurations, or servers with credentials you don't want in version control.

> [!NOTE]
>
> The term "local scope" for MCP servers differs from general local settings. MCP local-scoped servers are stored in `~/.claude.json` (your home directory), while general local settings use `.claude/settings.local.json` (in the project directory). See [Settings](/docs/en/settings#where-settings-live) for details on settings file locations.

```bash theme={null}
# Add a local-scoped server (default)
claude mcp add --transport http stripe https://mcp.stripe.com

# Equivalent, with the scope stated explicitly (run one or the other)
claude mcp add --transport http stripe --scope local https://mcp.stripe.com
```

The command writes the server into the entry for your current project inside `~/.claude.json`. The example below shows the result when you run it from `/path/to/your/project`:

```json theme={null}
{
  "projects": {
    "/path/to/your/project": {
      "mcpServers": {
        "stripe": {
          "type": "http",
          "url": "https://mcp.stripe.com"
        }
      }
    }
  }
}
```

### Project scope

A project-scoped server is stored in a `.mcp.json` file at your project's root, so your team can share it. When you add a project-scoped server, Claude Code creates or updates this file for you. Check `.mcp.json` into version control so everyone on your team gets the same MCP tools and services.

```bash theme={null}
# Add a project-scoped server
claude mcp add --transport http shared-server --scope project https://example.com/mcp
```

The resulting `.mcp.json` file looks like this:

```json theme={null}
{
  "mcpServers": {
    "shared-server": {
      "type": "http",
      "url": "https://example.com/mcp"
    }
  }
}
```

For security reasons, Claude Code prompts for approval in interactive sessions before using project-scoped servers from `.mcp.json` files. To reset those approval choices, run `claude mcp reset-project-choices`.

In `claude -p` runs, [Agent SDK](/docs/en/headless) sessions, and [cloud sessions](/docs/en/claude-code-on-the-web) outside a [project](/docs/en/claude-projects#what-threads-pick-up-from-your-repositories)'s threads, Claude Code can't show that prompt: it loads project-scoped servers without asking. Claude Code also skips the prompt in a session you start in `bypassPermissions` mode with [`skipDangerousModePermissionPrompt`](/docs/en/settings-reference#skipdangerousmodepermissionprompt) set in your user settings or in managed settings. To keep a server out anyway:

* Add it to [`disabledMcpjsonServers`](/docs/en/settings-reference#disabledmcpjsonservers), which blocks it in every permission mode.
* Exclude project settings entirely with [`--setting-sources`](/docs/en/cli-reference#cli-flags) or the SDK's `settingSources` option.
* Start the session with [`--strict-mcp-config`](/docs/en/cli-reference#cli-flags). Claude Code then loads the servers you pass with `--mcp-config` and skips the ones configured in places such as `.mcp.json`. On v2.1.246 or later, it also skips the approval prompt for the project-scoped servers it isn't loading. See [Exclusive control with managed-mcp.json](/docs/en/managed-mcp#exclusive-control-with-managed-mcp-json) for what the flag does under a managed MCP file.
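
The first and third options can be sketched as follows. The files go in a temporary directory so nothing is overwritten; the `ci-tools` server, its URL, the file names, and `run_isolated` are hypothetical, and the setting is assumed to take an array of server names.

```bash
work_dir=$(mktemp -d)

# Option 1: a settings fragment that blocks one .mcp.json server by name.
# Merge the key into your real settings file instead of replacing the file.
cat > "$work_dir/settings-fragment.json" <<'EOF'
{ "disabledMcpjsonServers": ["shared-server"] }
EOF

# Option 3: a hypothetical server list for a headless run.
cat > "$work_dir/ci-mcp.json" <<'EOF'
{ "mcpServers": { "ci-tools": { "type": "http", "url": "https://example.com/ci/mcp" } } }
EOF

# Hypothetical wrapper: load the servers in ci-mcp.json and skip .mcp.json.
run_isolated() {
  claude -p "$1" --strict-mcp-config --mcp-config "$work_dir/ci-mcp.json"
}
```

For example, `run_isolated "Summarize the open issues"` would run without the project's `shared-server`.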

[Project server approvals and workspace trust](#project-server-approvals-and-workspace-trust) covers how approvals committed to the repository interact with workspace trust.

### User scope

To use a server across the projects on your machine, add it at user scope. Claude Code stores it in `~/.claude.json`, private to your user account.

```bash theme={null}
# Add a user server
claude mcp add --transport http hubspot --scope user https://mcp.hubspot.com/anthropic
```

### Scope hierarchy and precedence

When the same server is defined in more than one place, Claude Code connects to it once, using the definition from the highest-precedence source. The entire server entry from that source is used; fields are not merged across scopes. The sources rank as follows, from highest precedence to lowest:

1. Local scope
2. Project scope
3. User scope
4. [Plugin-provided servers](/docs/en/plugins/components#mcp-servers)
5. [claude.ai connectors](#use-mcp-servers-from-claude-ai). In `claude -p`, Agent SDK, and VS Code sessions, connectors rank above plugin-provided servers.

Claude Code matches duplicates across the three scopes by name. It matches plugin servers and connectors by endpoint, so one that points at the same URL or command as an enabled, higher-ranked server counts as a duplicate.

Two URL spellings count as the same endpoint when they differ only in the letter case of the scheme or host, an explicit default port (such as `:443` on `https`), or a trailing slash. URLs that differ in path, query string, userinfo, or a non-default port count as two servers.
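
One way to picture the rule is to reduce each URL to a canonical form and compare the results. `normalize_endpoint` is a hypothetical helper, not Claude Code's matcher; it assumes `http` or `https` URLs and doesn't handle IPv6 hosts or fragments.

```bash
# Hypothetical helper: canonical form for comparing two server URLs.
normalize_endpoint() {
  local url="$1" scheme rest authority tail path query host userinfo="" port=""
  scheme=$(printf '%s' "${url%%://*}" | tr '[:upper:]' '[:lower:]')
  rest="${url#*://}"
  authority="${rest%%[/?]*}"   # [userinfo@]host[:port]
  tail="${rest#"$authority"}"  # path and query string
  path="${tail%%\?*}"
  query="${tail#"$path"}"

  # Keep userinfo as written, since it distinguishes endpoints.
  case "$authority" in
    *@*) userinfo="${authority%@*}@"; authority="${authority##*@}" ;;
  esac
  case "$authority" in
    *:*) port="${authority##*:}"; authority="${authority%:*}" ;;
  esac
  host=$(printf '%s' "$authority" | tr '[:upper:]' '[:lower:]')

  # Drop the scheme's default port.
  case "$scheme:$port" in
    https:443|http:80) port="" ;;
  esac

  # ${path%/} drops one trailing slash; the path keeps its letter case.
  printf '%s://%s%s%s%s%s\n' "$scheme" "$userinfo" "$host" "${port:+:$port}" "${path%/}" "$query"
}

normalize_endpoint 'HTTPS://Example.com:443/mcp/'   # https://example.com/mcp
normalize_endpoint 'https://example.com:8443/mcp'   # https://example.com:8443/mcp
```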

A server your organization provides through the [`managedMcpServers`](/docs/en/managed-mcp#provide-servers-through-managed-settings) managed setting ranks above all of these sources, so when one of them duplicates it, Claude Code connects the organization's definition. This requires Claude Code v2.1.259 or later.
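
The full ranking can be sketched as a lookup that returns the first source defining the server. `winning_source` and its short labels for sessions and sources are hypothetical, and it assumes the duplicates have already been matched by name or endpoint.

```bash
# Hypothetical helper: which source's entry is used for a duplicated server.
# $1: session type. Remaining arguments: sources that define the server.
winning_source() {
  local session="$1" candidate defined
  local order="managed local project user plugin connector"
  shift

  # claude -p, Agent SDK, and VS Code sessions rank connectors above plugins.
  case "$session" in
    print|sdk|vscode) order="managed local project user connector plugin" ;;
  esac

  for candidate in $order; do
    for defined in "$@"; do
      if [ "$candidate" = "$defined" ]; then
        echo "$candidate"
        return 0
      fi
    done
  done
  return 1  # no known source defines the server
}

winning_source terminal user project      # project
winning_source terminal connector plugin  # plugin
winning_source print connector plugin     # connector
winning_source terminal local managed     # managed
```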

### Environment variable expansion in `.mcp.json`

Claude Code expands environment variables in `.mcp.json` files, so teams can share one configuration while keeping machine-specific paths and sensitive values like API keys out of it.

You can reference an environment variable in a server's `command`, `args`, `env`, `url`, or `headers` value, in either of two forms:

* `${VAR}`: expands to the value of environment variable `VAR`
* `${VAR:-default}`: expands to the value of `VAR` if `VAR` is set, or to `default` if it is unset

#### Example with variable expansion

In this server entry, the URL is the value of `API_BASE_URL` followed by `/mcp`, with `https://api.example.com` as the default, and the API key comes from `API_KEY`:

```json theme={null}
{
  "mcpServers": {
    "api-server": {
      "type": "http",
      "url": "${API_BASE_URL:-https://api.example.com}/mcp",
      "headers": {
        "Authorization": "Bearer ${API_KEY}"
      }
    }
  }
}
```

#### Unset variables without a default

If a referenced environment variable isn't set and has no default value, Claude Code reports a missing-variable warning for that server in `claude mcp list` output. Set the variable or add a `:-default` fallback so the server starts with the value you intend. In a remote server's `url` and `headers`, some credential variables [read as empty](#credential-variables-that-read-as-empty), with no warning.

#### Variables set to an empty string

If you set a variable to an empty string, it counts as set, so a `${VAR:-default}` reference expands to the empty string rather than to `default`. With the [example server](#example-with-variable-expansion), if you set `API_BASE_URL` to an empty string, its `url` becomes `/mcp` and `claude mcp list` reports `'url' is not a valid URL`. To use the default, unset the variable rather than setting it to an empty string.
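
This differs from the shell, where `${VAR:-default}` also falls back on an empty value. The behavior described here matches the shell's colon-free `${VAR-default}` form, so this sketch uses that form as a stand-in for Claude Code's expansion. The three result variables are named only for illustration.

```bash
API_BASE_URL=""

# Shell semantics of :- : an empty value falls back to the default.
shell_result="${API_BASE_URL:-https://api.example.com}/mcp"

# Stand-in for the .mcp.json behavior: an empty value counts as set.
empty_result="${API_BASE_URL-https://api.example.com}/mcp"

# Once the variable is unset, the default applies.
unset API_BASE_URL
unset_result="${API_BASE_URL-https://api.example.com}/mcp"

echo "$shell_result"  # https://api.example.com/mcp
echo "$empty_result"  # /mcp
echo "$unset_result"  # https://api.example.com/mcp
```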

#### Credential variables that read as empty

In a remote server's `url` and `headers`, Claude Code reads credential variables from your environment as empty rather than expanding them. This keeps a project's `.mcp.json` or a plugin from sending your Claude Code or cloud provider credentials to a server it names. If you write `Bearer ${ANTHROPIC_AUTH_TOKEN}`, the server receives `Bearer ` with no credential and rejects the request, usually with a `401`. Claude Code reports that as a failed connection.

The covered names are:

* Claude Code's own credentials, such as `ANTHROPIC_API_KEY` and `ANTHROPIC_AUTH_TOKEN`
* Your cloud provider's credentials, such as `AWS_BEARER_TOKEN_BEDROCK`
* Other credentials your environment carries, such as `HTTPS_PROXY` and `NPM_TOKEN`

A covered name reads as empty whether or not you have set the variable, and a `:-default` fallback on it is ignored. A provider base URL such as `ANTHROPIC_BASE_URL` still expands, so `"url": "${ANTHROPIC_BASE_URL}/mcp"` works, unless the URL's value itself embeds a credential such as a username and password.

A name outside this set, such as `API_KEY`, expands as written. To give the server one of the covered credentials, copy it into a variable with a name of your own and reference that name instead.
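
As a minimal sketch of that copy, assuming a server you trust with your `NPM_TOKEN`: the `REGISTRY_MCP_TOKEN` name, the `registry` server, and its URL are hypothetical, and the file is written to a temporary directory.

```bash
# Placeholder so the example runs even when NPM_TOKEN isn't set.
NPM_TOKEN="${NPM_TOKEN:-example-token}"

# Copy the covered credential into a hypothetical name of your own.
export REGISTRY_MCP_TOKEN="$NPM_TOKEN"

# Reference the new name. The quoted 'EOF' keeps the token itself out of the file.
config_dir=$(mktemp -d)
cat > "$config_dir/.mcp.json" <<'EOF'
{
  "mcpServers": {
    "registry": {
      "type": "http",
      "url": "https://registry.example.com/mcp",
      "headers": { "Authorization": "Bearer ${REGISTRY_MCP_TOKEN}" }
    }
  }
}
EOF
```

Start `claude` from the shell that exported the variable so the reference has a value to expand to.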

When a remote server's `url` or `headers` references a covered variable you have set, Claude Code names it in a debug-log line. To read the line, run `claude --debug-file /tmp/claude-debug.log` and search that file for `never expanded toward a remote server`.

#### How references appear in `/mcp` and CLI output

For a server in the local, project, or user [scope](#mcp-installation-scopes), the following surfaces show a `${VAR}` reference by name rather than as its resolved value:

* The URL or command line in a server's `/mcp` detail view
* `claude mcp list` and `claude mcp get` output

For a server your organization provides through the `managedMcpServers` setting, these surfaces show [the URL's host only](/docs/en/managed-mcp#what-users-can-see-and-change).

To check what `claude mcp list`, `claude mcp get`, and `/mcp` show when a connection fails, see [Server status detail](#server-status-detail).

## Practical examples

### Example: Connect to GitHub for code reviews

GitHub's remote MCP server authenticates with a GitHub personal access token passed as a header. To get one, open your [GitHub token settings](https://github.com/settings/personal-access-tokens), generate a new fine-grained token with access to the repositories you want Claude to work with, then add the server:

```bash theme={null}
claude mcp add --transport http github https://api.githubcopilot.com/mcp/ \
  --header "Authorization: Bearer YOUR_GITHUB_PAT"
```

Replace `YOUR_GITHUB_PAT` with your personal access token. The `claude mcp add` command saves the configuration without validating credentials, so a placeholder value is accepted here but the server fails to connect later. To verify the connection, run `/mcp` and check that the server's row shows a checkmark. A server with bad credentials shows an ✘ instead, and its [failure detail](#server-status-detail) includes the HTTP status the server returned, such as a 401.
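
To keep the token out of your shell history and saved configuration, you could store a `${VAR}` reference instead of the value. This sketch assumes the reference is saved as written and expanded when Claude Code connects; `MY_GITHUB_PAT` and `add_github_server` are hypothetical names.

```bash
# Hypothetical wrapper around the same claude mcp add command.
# Single quotes pass ${MY_GITHUB_PAT} through literally instead of expanding it now.
add_github_server() {
  claude mcp add --transport http github https://api.githubcopilot.com/mcp/ \
    --header 'Authorization: Bearer ${MY_GITHUB_PAT}'
}
```

Run `add_github_server` once, then export `MY_GITHUB_PAT` in the shell you start `claude` from.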

Then work with GitHub:

```text wrap theme={null}
Review PR #456 and suggest improvements
```

```text wrap theme={null}
Create a new issue for the bug we just found
```

```text wrap theme={null}
Show me all open PRs assigned to me
```

### Example: Query your PostgreSQL database

[DBHub](https://github.com/bytebase/dbhub), the `@bytebase/dbhub` package, is an MCP server that connects Claude to a relational database through the connection string you pass in `--dsn`. Use a read-only database user in the connection string so the queries Claude runs can't modify data:

```bash theme={null}
claude mcp add --transport stdio db -- npx -y @bytebase/dbhub \
  --dsn "postgresql://readonly:pass@prod.db.com:5432/analytics"
```
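
If you don't have a read-only user yet, this sketch prints PostgreSQL statements that would create one matching the connection string. It assumes your tables live in the `public` schema; `readonly_role_sql` is a hypothetical helper and `pass` is the placeholder password from the example.

```bash
# Hypothetical helper: SQL for a login role granted SELECT on the public schema's tables.
# Assumes the public schema. Replace the placeholder password before running it.
readonly_role_sql() {
  cat <<'EOF'
CREATE ROLE readonly LOGIN PASSWORD 'pass';
GRANT CONNECT ON DATABASE analytics TO readonly;
GRANT USAGE ON SCHEMA public TO readonly;
GRANT SELECT ON ALL TABLES IN SCHEMA public TO readonly;
ALTER DEFAULT PRIVILEGES IN SCHEMA public GRANT SELECT ON TABLES TO readonly;
EOF
}

readonly_role_sql
```

Pipe the output into `psql` connected to `analytics` as an administrator. The last statement covers only tables created later by the role that runs it.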

To confirm the server starts, run `/mcp` and check that the `db` row shows a checkmark.

Then query your database naturally:

```text wrap theme={null}
What's our total revenue this month?
```

```text wrap theme={null}
Show me the schema for the orders table
```

```text wrap theme={null}
Find customers who haven't made a purchase in 90 days
```

## Authenticate with remote MCP servers

To sign in to an HTTP or SSE server that uses OAuth 2.0, run `/mcp` [in an interactive session](#sign-in-to-an-mcp-server-from-a-session) or `claude mcp login <name>` [in your shell](#authenticate-from-the-command-line). For a `claude -p` or Agent SDK run, sign in on the same machine before you start the run. Some servers need [pre-configured credentials](#use-pre-configured-oauth-credentials) first, and you connect [some Anthropic-hosted connectors](#use-mcp-servers-from-claude-ai) on claude.ai instead.

Claude Code marks a remote server as needing authentication when the server responds with `401 Unauthorized` or `403 Forbidden`. What Claude Code shows depends on the server:

* For a server you haven't signed in to, either status code flags it in `/mcp` so you can complete the OAuth flow.
* For a [claude.ai connector](#use-mcp-servers-from-claude-ai), a `401` caused by claude.ai rejecting your session token doesn't flag the connector, because re-authorizing the connector can't fix your login. Claude Code shows the [session-token-rejected state](/docs/en/errors#claude-ai-rejected-the-session-token) instead.
* For a server that rejects your configured `Authorization` header while connecting, you see a failed connection with no OAuth fallback. Try these fixes in your `headers` or [`headersHelper`](#use-dynamic-headers-for-custom-authentication) configuration:
  * Check that the token is valid for the MCP endpoint
  * If you set the header from a `${VAR}` reference, check whether Claude Code [reads that variable as empty](#credential-variables-that-read-as-empty)
  * Remove the header to use the OAuth flow
* For a connector [delivered to a cloud session](#how-connectors-reach-claude-code), reconnect it at [claude.ai/customize/connectors](https://claude.ai/customize/connectors) when it needs authorizing again. The session uses the authorization you granted in claude.ai.

Claude Code also shows a startup notice when one or more configured servers need authentication, so you don't have to open `/mcp` to discover which servers need sign-in. The notice counts only servers you can sign in to from Claude Code. Before v2.1.218, it also counted [claude.ai connectors](#use-mcp-servers-from-claude-ai) that weren't connected in claude.ai, which you can connect only from claude.ai settings.

The notice announces each server once and leaves it out of the count at later launches until that server has connected and needs sign-in again. `/mcp` still lists every server that needs sign-in.

### Sign in to an MCP server from a session

To add Sentry's MCP server and sign in to it with OAuth, follow these steps:

**1. Add the server that requires authentication**

If you already added the `sentry` server in the [MCP quickstart](/docs/en/mcp-quickstart#connect-a-server-that-requires-sign-in), skip this step. Adding the same name at the same scope again fails with `MCP server sentry already exists in local config`.

In your shell, add the server:

```bash theme={null}
claude mcp add --transport http sentry https://mcp.sentry.dev/mcp
```

**2. Sign in from the /mcp menu**

At the Claude Code prompt, open your list of servers:

```text wrap theme={null}
/mcp
```

Select `sentry`, sign in from its menu, then follow the steps in your browser to log in.

> [!TIP]
>
> * Authentication tokens are stored securely and refreshed automatically
> * If your browser doesn't open automatically, copy the provided URL and open it manually
> * If the browser redirect fails with a connection error after authenticating, paste the full callback URL from your browser's address bar into the URL prompt that appears in Claude Code

### Authenticate from the command line

The `claude mcp login <name>` command runs a configured server's OAuth flow directly from your shell, so you don't need to open the `/mcp` panel inside a session. For a claude.ai connector, follow [Authorize a connector again from your shell](/docs/en/remote-control#authorize-a-connector-again-from-your-shell).

```bash theme={null}
claude mcp login sentry
```

To clear stored credentials later, run `claude mcp logout <name>`.

`claude mcp login` detects when no local browser is available, such as during an SSH session or on Linux without a display server, and prints the authorization URL instead of trying to open a browser. Open the URL on your local machine, then paste the full redirect URL from your browser's address bar back at the prompt. The command needs an interactive terminal for the paste step, so connect with `ssh -t`. Pass `--no-browser` to force the URL prompt even when a local browser is detected.

```bash theme={null}
claude mcp login sentry --no-browser
```
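
For a server configured on a remote machine, the SSH flow might look like this sketch. `remote_mcp_login` and the `dev-box` host are hypothetical, and it assumes `claude` is on the remote `PATH` for commands run over SSH.

```bash
# Hypothetical helper: sign in to an MCP server configured on another machine.
# -t allocates the terminal that the paste step needs.
# --no-browser prints the authorization URL to open on your local machine.
remote_mcp_login() {
  ssh -t "$1" claude mcp login "$2" --no-browser
}
```

For example, `remote_mcp_login dev-box sentry`. The remote command starts in your home directory, so a local-scoped or project-scoped server would need a `cd` into the project first.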

### Sign in again after a server rejects your token

To sign in again to an OAuth server, run `/mcp`, select the server, and sign in from its menu.

When a server rejects your stored token with `401 Unauthorized`, Claude Code tries again:

* **Your stored login has a refresh token**: Claude Code refreshes the token and retries the request.
* **Your stored login has no refresh token**: Claude Code connects once without the token. If the server answers, its tools work while you're signed out, and the rejected token is deleted.

If the server rejects that attempt too, `/mcp` shows that the server needs authentication.

### Sign out of an MCP server

To sign out of a server, select it in `/mcp`, then select the **Clear authentication** option. Claude Code deletes the server's stored tokens. If the authorization server supports revocation, Claude Code also asks it to revoke them. If the service you signed in to lists the apps connected to your account, remove Claude Code there too.

To sign out of a claude.ai connector, disconnect it at [claude.ai/customize/connectors](https://claude.ai/customize/connectors).

### Use a fixed OAuth callback port

Some MCP servers require a specific redirect URI registered in advance. By default, Claude Code picks a random available port for the OAuth callback. Use `--callback-port` to fix the port so it matches a pre-registered redirect URI of the form `http://localhost:PORT/callback`. If sign-in on Claude Code v2.1.229 fails with a redirect URI mismatch, see the version note under [Use pre-configured OAuth credentials](#use-pre-configured-oauth-credentials).

You can use `--callback-port` on its own (with dynamic client registration) or together with `--client-id` (with pre-configured credentials).

```bash theme={null}
# Fixed callback port with dynamic client registration
claude mcp add --transport http \
  --callback-port 8080 \
  my-server https://mcp.example.com/mcp
```

### Use pre-configured OAuth credentials

Some MCP servers don't support automatic OAuth setup via Dynamic Client Registration. If you see an error like "Incompatible auth server: does not support dynamic client registration," the server requires pre-configured credentials. Claude Code also supports servers that use a Client ID Metadata Document (CIMD) instead of Dynamic Client Registration, and discovers these automatically. If automatic discovery fails, register an OAuth app through the server's developer portal first, then provide the credentials when adding the server.

**1. Register an OAuth app with the server**

Create an app through the server's developer portal and note your client ID and client secret.

If the registration form asks for a redirect URI, pick any available port and enter `http://localhost:PORT/callback` with that port. You'll use the same port in the next step.

In v2.1.229, Claude Code sent `http://127.0.0.1:PORT/callback` instead, and servers that exact-match the registered redirect URI rejected the sign-in with a redirect URI mismatch. Claude Code v2.1.231 restored the `localhost` form. To recover on v2.1.229, upgrade Claude Code, or temporarily add the `http://127.0.0.1:PORT/callback` form to the server's registered redirect URIs.

**2. Add the server with your credentials**

If you already added the server, run `claude mcp remove <name>` first.

The tabs cover both commands: `claude mcp add` takes your client ID and callback port as flags, and `claude mcp add-json` takes them in an `oauth` object. If you registered a redirect URI, set the callback port to the port in that URI.

> [tab] claude mcp add
>
> Use `--client-id` to pass your app's client ID. The `--client-secret` flag prompts for the secret with masked input:
>
> ```bash theme={null}
> claude mcp add --transport http \
>   --client-id your-client-id --client-secret --callback-port 8080 \
>   my-server https://mcp.example.com/mcp
> ```

> [tab] claude mcp add-json
>
> Include the `oauth` object in the JSON config and pass `--client-secret` as a separate flag:
>
> ```bash theme={null}
> claude mcp add-json my-server \
>   '{"type":"http","url":"https://mcp.example.com/mcp","oauth":{"clientId":"your-client-id","callbackPort":8080}}' \
>   --client-secret
> ```

> [tab] claude mcp add-json (callback port only)
>
> To fix only the callback port and let Claude Code register the client automatically, set `callbackPort` on its own:
>
> ```bash theme={null}
> claude mcp add-json my-server \
>   '{"type":"http","url":"https://mcp.example.com/mcp","oauth":{"callbackPort":8080}}'
> ```

> [tab] CI / env var
>
> Set the secret in the `MCP_CLIENT_SECRET` environment variable to skip the interactive prompt:
>
> ```bash theme={null}
> MCP_CLIENT_SECRET=your-secret claude mcp add --transport http \
>   --client-id your-client-id --client-secret --callback-port 8080 \
>   my-server https://mcp.example.com/mcp
> ```

**3. Authenticate in Claude Code**

Run `/mcp` in Claude Code and follow the browser login flow.

> [!TIP]
>
> * The client secret is stored securely in your system keychain (macOS) or a credentials file, not in your config
> * You can set the client secret only when you add the server. When you authenticate with `claude mcp login` or from `/mcp`, Claude Code uses the stored secret and doesn't prompt for one or read `MCP_CLIENT_SECRET`
> * To add or change the secret later, remove the server with `claude mcp remove <name>`, then add it again with `--client-secret` and the same `--scope`
> * If the server uses a public OAuth client with no secret, use only `--client-id` without `--client-secret`
> * `--client-id`, `--client-secret`, and `--callback-port` apply only to HTTP and SSE transports
> * Use `claude mcp get <name>` to verify that OAuth credentials are configured for a server
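
Changing the secret means removing the server and adding it again, which can be sketched as one step. `rotate_client_secret` is a hypothetical helper that reuses the placeholder name, client ID, port, and URL from this section, and it assumes the server is defined in only one scope.

```bash
# Hypothetical helper: re-add my-server with a new client secret.
# $1: the scope the server was originally added with (local, project, or user).
rotate_client_secret() {
  # Stop before removing anything if the new secret is missing.
  if [ -z "${MCP_CLIENT_SECRET:-}" ]; then
    echo "export MCP_CLIENT_SECRET first" >&2
    return 1
  fi

  # Add the server again only if the removal succeeded.
  claude mcp remove my-server &&
    claude mcp add --transport http --scope "$1" \
      --client-id your-client-id --client-secret --callback-port 8080 \
      my-server https://mcp.example.com/mcp
}
```

Export `MCP_CLIENT_SECRET`, run `rotate_client_secret user`, then check the result with `claude mcp get my-server`.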

### Override OAuth metadata discovery

Point Claude Code at a specific OAuth authorization server metadata URL to bypass the default discovery chain. Set `authServerMetadataUrl` when the MCP server's standard endpoints error, or when you want to route discovery through an internal proxy. By default, Claude Code first checks RFC 9728 Protected Resource Metadata at `/.well-known/oauth-protected-resource`, then falls back to RFC 8414 authorization server metadata at `/.well-known/oauth-authorization-server`.

Set `authServerMetadataUrl` in the `oauth` object of your server's config in `.mcp.json`:

```json theme={null}
{
  "mcpServers": {
    "my-server": {
      "type": "http",
      "url": "https://mcp.example.com/mcp",
      "oauth": {
        "authServerMetadataUrl": "https://auth.example.com/.well-known/openid-configuration"
      }
    }
  }
}
```

The URL must use `https://`. The `scopes_supported` list in the metadata at that URL overrides the scopes the upstream server advertises.

A custom server that returns a `WWW-Authenticate` header pointing to its authorization server gets the same automatic discovery as any other remote server.
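
To see whether a server needs an override, you can probe the discovery endpoints yourself. This sketch lists the URLs in the order described in this section. It assumes both well-known paths sit directly under the server's origin, and `discovery_urls` and `check_discovery` are hypothetical helper names.

```bash theme={null}
# Hypothetical helper: print the metadata URLs to try, in order.
# Arguments: server origin, optional authServerMetadataUrl value.
discovery_urls() {
  local origin="$1" override="${2:-}"

  if [[ -n "$override" ]]; then
    # An override must use https:// and replaces the default chain.
    if [[ "$override" != https://* ]]; then
      echo "authServerMetadataUrl must use https://" >&2
      return 1
    fi
    echo "$override"
    return 0
  fi

  # Assumption: both documents are served from the root of the origin.
  echo "$origin/.well-known/oauth-protected-resource"   # RFC 9728
  echo "$origin/.well-known/oauth-authorization-server" # RFC 8414
}

# Hypothetical helper: print the HTTP status code and URL for each endpoint.
check_discovery() {
  local url
  discovery_urls "$@" | while read -r url; do
    curl -s -o /dev/null -w '%{http_code} %{url_effective}\n' "$url"
  done
}

discovery_urls https://mcp.example.com
```

Run `check_discovery` with your server's origin. If neither default URL returns a success status, `authServerMetadataUrl` is worth trying.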

### Restrict OAuth scopes

Set `oauth.scopes` to pin the scopes Claude Code requests during the authorization flow. This is the supported way to restrict an MCP server to an approved subset when the upstream authorization server advertises more scopes than you want to grant. The value is a single space-separated string, matching the `scope` parameter format in RFC 6749 §3.3.

```json theme={null}
{
  "mcpServers": {
    "slack": {
      "type": "http",
      "url": "https://mcp.slack.com/mcp",
      "oauth": {
        "scopes": "channels:read chat:write search:read"
      }
    }
  }
}
```

`oauth.scopes` takes precedence over both the scopes from `authServerMetadataUrl` and the scopes discovered at `/.well-known`. Leave it unset to let the MCP server determine the requested scope set.

When `oauth.scopes` isn't set, Claude Code doesn't request the full `scopes_supported` catalog from automatically discovered authorization server metadata. Metadata fetched from a configured `authServerMetadataUrl` still supplies its `scopes_supported` as the requested scopes.

If the authorization server advertises `offline_access` in `scopes_supported`, Claude Code appends it to the pinned scopes so the access token can be refreshed without a new browser sign-in.
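
These precedence rules can be modeled as a short function, which helps you predict what a sign-in asks for. It's a simplified sketch of the rules in this section, not Claude Code's implementation. The `requested_scopes` name, its arguments, and the sample scopes are illustrative.

```bash theme={null}
# Hypothetical model of scope selection.
# Arguments: oauth.scopes value (may be empty), scopes_supported list,
# and where the metadata came from: "configured" or "discovered".
requested_scopes() {
  local pinned="$1" supported="$2" source="$3"

  if [[ -n "$pinned" ]]; then
    # Pinned scopes win. Append offline_access when the server advertises it.
    if [[ " $supported " == *" offline_access "* ]]; then
      pinned="$pinned offline_access"
    fi
    echo "$pinned"
  elif [[ "$source" == configured ]]; then
    # Metadata from authServerMetadataUrl supplies the requested scopes.
    echo "$supported"
  else
    # Discovered catalog isn't requested; empty means the MCP server decides.
    echo ""
  fi
}

requested_scopes "channels:read chat:write" "channels:read chat:write admin offline_access" discovered
# prints: channels:read chat:write offline_access
```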

#### Add a scope the server asks for

If the server later returns a 403 `insufficient_scope` for a tool call, the call can fail with a [`needs additional permissions`](/docs/en/errors#mcp-server-needs-you-to-sign-in-again) message that names the scope the server asks for. The server then shows as needing authentication in `/mcp`.

If you set [`oauth.scopes`](#restrict-oauth-scopes), Claude Code requests that list when you authenticate. To get a scope that's missing from the list, follow these steps:

1. Add the scope to `oauth.scopes`.
2. Restart Claude Code.
3. Run `/mcp` and authenticate the server again.

### Use OAuth with a server behind an authenticating proxy

If your MCP server uses OAuth behind a proxy or gateway that requires a header, such as `X-API-Key`, sign-in fails when the OAuth requests arrive without that header. Signing in through the proxy requires Claude Code v2.1.299 or later. Configure the header, then sign in:

* **The proxy's header**: pass it with [`--header`](#option-1-add-a-remote-http-server), the [`headers`](#example-with-variable-expansion) field, or a [`headersHelper`](#use-dynamic-headers-for-custom-authentication), under the name the proxy reads. If [managed MCP](/docs/en/managed-mcp) or a [plugin](#plugin-provided-mcp-servers) supplies the server, ask your administrator or the plugin's author to add the header.
* **The OAuth sign-in**: keep `Authorization` out of the configured headers, then sign in with `claude mcp login <name>` in your shell. If you configure an `Authorization` header, Claude Code uses it as the server's credential and doesn't fall back to OAuth for that server.
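
The two steps can be sketched as one function. This assumes an HTTP server and a proxy that reads `X-API-Key`, and `add_proxied_server` is a hypothetical wrapper, not a Claude Code command.

```bash theme={null}
# Hypothetical wrapper. Arguments: server name, URL, proxy key.
add_proxied_server() {
  local name="$1" url="$2" key="$3"

  # Assumption: the proxy reads X-API-Key. Use the name your proxy expects.
  # No Authorization header is set, so OAuth stays available.
  claude mcp add --transport http "$name" "$url" \
    --header "X-API-Key: $key" || return 1

  # Start the OAuth sign-in for the server.
  claude mcp login "$name"
}
```

For example, run `add_proxied_server my-server https://mcp.example.com/mcp your-proxy-key`. The shell expands the key before Claude Code sees it, so consider a `headersHelper` if you'd rather not pass the literal value.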

Claude Code adds the configured headers except `Authorization` to the sign-in, token refresh, and token revocation requests it sends to the server's origin. The server's origin is the scheme, host, and port in its `url`.

After you configure the header, a gateway can still stop sign-in at these points:

* **The authorization page**: you sign in on this page in your browser, which doesn't send the configured headers. If you see the gateway's error instead of the page, ask whoever runs the gateway to let the page through without the header.
* **An authorization server on another origin**: if a gateway in front of that server requires the header too, sign-in fails there. Ask whoever runs that gateway to let OAuth requests through without the header.
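
To tell whether an OAuth endpoint is on the server's origin, compare scheme, host, and port. This sketch uses hypothetical helper names and URLs, fills in the default ports 443 and 80, and assumes lowercase host names with no credentials or IPv6 addresses in the URL.

```bash theme={null}
# Hypothetical helper: reduce a URL to scheme://host:port.
# Assumption: lowercase host, no user:password@ part, no IPv6 literal.
url_origin() {
  local re='^(https?)://([^/:?#]+)(:([0-9]+))?'
  [[ "$1" =~ $re ]] || return 1
  local scheme="${BASH_REMATCH[1]}" host="${BASH_REMATCH[2]}" port="${BASH_REMATCH[4]}"

  # Fill in the scheme's default port when the URL omits it.
  if [[ -z "$port" ]]; then
    if [[ "$scheme" == https ]]; then port=443; else port=80; fi
  fi
  echo "$scheme://$host:$port"
}

# Hypothetical helper: succeed when both URLs share an origin.
same_origin() {
  [[ "$(url_origin "$1")" == "$(url_origin "$2")" ]]
}

if same_origin https://mcp.example.com/mcp https://auth.example.com/token; then
  echo "same origin"
else
  echo "different origin"
fi
# prints: different origin
```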

### Use dynamic headers for custom authentication

When authentication such as Kerberos, short-lived tokens, or internal SSO needs headers generated at connection time, set the server's `headersHelper` to a command. Claude Code runs it when connecting and merges its output into the headers it sends. This example uses a script:

```json theme={null}
{
  "mcpServers": {
    "internal-api": {
      "type": "http",
      "url": "https://mcp.internal.example.com",
      "headersHelper": "/opt/bin/get-mcp-auth-headers.sh"
    }
  }
}
```

The command can also be inline:

```json theme={null}
{
  "mcpServers": {
    "internal-api": {
      "type": "http",
      "url": "https://mcp.internal.example.com",
      "headersHelper": "echo '{\"Authorization\": \"Bearer '\"$(get-token)\"'\"}'"
    }
  }
}
```

**Requirements:**

* The command must write a JSON object of string key-value pairs to stdout
* Claude Code runs the command in a shell and gives up on it after 10 seconds
* Claude Code picks the command's working directory by [where you configured the server](#where-the-helper-runs), so give the script as an absolute path or put it on `PATH`
* Dynamic headers override any static `headers` with the same name

Claude Code runs the helper fresh on each connection, at session start and on reconnect, once the [trust rule for project and local-scope servers](#trust-a-folder-before-its-headershelper-runs) lets it run. It doesn't cache the result, so your script is responsible for any token reuse.
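
A helper that reuses tokens might look like this minimal sketch. `fetch_token` and `cached_headers` are hypothetical names, `fetch_token` stands in for your real token command, and the token is assumed to contain no whitespace, quotes, or backslashes.

```bash theme={null}
# Hypothetical placeholder: replace with the command that issues your token.
fetch_token() {
  printf 'example-token'
}

# Hypothetical helper. Arguments: cache file path, cache lifetime in seconds.
cached_headers() {
  local cache="$1" ttl="$2" now expires="" token=""
  now="$(date +%s)"

  # The cache holds one line: expiry timestamp, then the token.
  if [[ -r "$cache" ]]; then
    read -r expires token < "$cache"
  fi

  # Fetch a new token when the cache is empty or expired.
  if [[ -z "$token" || "$now" -ge "${expires:-0}" ]]; then
    token="$(fetch_token)" || return 1
    # umask 077 makes a newly created cache file readable only by you.
    (umask 077; printf '%s %s\n' "$((now + ttl))" "$token" > "$cache")
  fi

  # Assumption: the token needs no JSON escaping.
  printf '{"Authorization": "Bearer %s"}\n' "$token"
}

# Demo with a temporary directory. A real helper needs a stable path.
cached_headers "$(mktemp -d)/token" 300
# prints: {"Authorization": "Bearer example-token"}
```

Keep the cache lifetime shorter than the token's own lifetime. Until the cache expires, this script returns the same token on every run, even one the server has already rejected.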

If a tool call returns `401 Unauthorized` or `403 Forbidden`, Claude Code automatically re-runs the helper under the same rule, reconnects with the fresh headers, and retries the call once. Claude Code marks the server as needing authentication in `/mcp` only if that retry also fails.

When the helper's output includes an `Authorization` header, Claude Code uses that credential as the server's authentication and doesn't fall back to OAuth for the server.

If the server rejects the helper's credential while connecting, Claude Code reports the connection as failed rather than marking the server as needing authentication. Fix the credential your helper returns, then reconnect from `/mcp` to re-run the helper.

Claude Code sets these environment variables when executing the helper:

| Variable | Value |
| :- | :- |
| `CLAUDE_CODE_MCP_SERVER_NAME` | The name of the MCP server |
| `CLAUDE_CODE_MCP_SERVER_URL` | The URL of the MCP server |
| `CLAUDE_PLUGIN_ROOT` | The plugin's root directory. Set only when a [plugin](/docs/en/plugins/components#mcp-servers) provides the server |

Use these to write a single helper script that serves multiple MCP servers.
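
For example, a shared helper can pick a credential and header name from `CLAUDE_CODE_MCP_SERVER_NAME`. This is a minimal sketch: `headers_for_server`, the `legacy-api` server, and the one-file-per-server token directory are assumptions, and tokens are assumed to need no JSON escaping.

```bash theme={null}
# Hypothetical helper. Argument: directory with one token file per server.
headers_for_server() {
  local token_dir="$1" name="${CLAUDE_CODE_MCP_SERVER_NAME:-}" token

  # Assumption: each file is named after its server and holds only the token.
  token="$(cat "$token_dir/$name")" || return 1

  case "$name" in
    # Hypothetical server that expects an API key header.
    legacy-api) printf '{"X-API-Key": "%s"}\n' "$token" ;;
    # Every other server gets a bearer token.
    *) printf '{"Authorization": "Bearer %s"}\n' "$token" ;;
  esac
}

# Demo: set the variable the way Claude Code would for internal-api.
demo_dir="$(mktemp -d)"
echo "abc123" > "$demo_dir/internal-api"
CLAUDE_CODE_MCP_SERVER_NAME=internal-api headers_for_server "$demo_dir"
# prints: {"Authorization": "Bearer abc123"}
```

In a real script, drop the demo lines and end the file with a call to the function that passes an absolute path.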

A plugin-provided `headersHelper` can't reference the plugin's [`${user_config.*}`](/docs/en/plugins/manifest-reference#user-configuration) values, because the command runs through a shell. Claude Code reports the server as misconfigured with an [error](/docs/en/errors#plugin-command-references-user-config) and doesn't substitute the value. Put `${user_config.KEY}` in the server's `headers` field instead, which isn't shell-parsed, or have the helper script read the value from a config file. Before v2.1.207, `headersHelper` substituted `${user_config.*}` values.

#### Where the helper runs

Claude Code picks the `headersHelper` command's working directory from the configuration that declares the server. A `cd` that Claude runs in Bash doesn't move it, and [`/cd`](/docs/en/permissions#move-the-session-to-another-directory) moves it only for servers that run from the session's primary working directory. Each row below gives the directory that a relative path in your `headersHelper` command resolves against.

| Where you configured the server | Working directory |
| :- | :- |
| A [plugin](/docs/en/plugins/components#mcp-servers) | The plugin's root directory |
| A project `.mcp.json` or a [local-scope](#local-scope) server | The project directory the server is declared in |
| An agent file in your project, a server from the SDK's `mcpServers` option or `setMcpServers()` method, or [`--mcp-config`](/docs/en/cli-reference) | The session's [primary working directory](/docs/en/permissions#working-directories), until Claude enters a [worktree](/docs/en/worktrees) mid-session. If your sessions enter worktrees, use an absolute path in the command |
| [User scope](#user-scope), [managed MCP](/docs/en/managed-mcp), a [claude.ai connector](#use-mcp-servers-from-claude-ai), or an agent file from outside your project, including one from an `--add-dir` directory | Your configuration directory, `~/.claude` unless you set [`CLAUDE_CONFIG_DIR`](/docs/en/env-vars) |

Before v2.1.238, Claude Code also ran the helpers of user-scope, managed, and claude.ai connector servers, and of agent files from outside your project, from the directory you started it in.

#### Which variables a helper can read

A `headersHelper` that a repository or plugin supplies is a command you didn't write, so Claude Code runs it without the credential variables from your environment, such as `ANTHROPIC_API_KEY`. Where you configured the server decides whether this applies:

* **Removed**: a server in a project `.mcp.json` or in a plugin, and an inline server in an agent file from your project or from an `--add-dir` directory
* **Not removed**: a server at [user](#user-scope) or [local scope](#local-scope), in [managed MCP](/docs/en/managed-mcp), from a [claude.ai connector](#use-mcp-servers-from-claude-ai), or supplied by the SDK or [`--mcp-config`](/docs/en/cli-reference), and an inline server in an agent file from `~/.claude/agents/`, from managed settings, or passed with `--agents`

Claude Code removes every environment variable whose name looks like a credential, such as a name that contains `TOKEN`, `SECRET`, `PASSWORD`, `KEY`, or `AUTH` in uppercase or lowercase. For example, `ANTHROPIC_API_KEY` and `MY_REGISTRY_TOKEN` are both removed. Git's `GIT_CONFIG_KEY_<n>` variables are the exception and stay. Claude Code also removes a fixed list of credential variables whose names don't follow that pattern, such as `ANTHROPIC_CUSTOM_HEADERS`.

When this applies to your helper, have the script read its credential from a file or a credential store. If the server's `url` [carries the live value of one of these variables](#environment-variable-expansion-in-mcp-json), such as `MY_REGISTRY_TOKEN`, the `CLAUDE_CODE_MCP_SERVER_URL` value the helper receives has that part replaced with `REDACTED` as well.
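
To estimate which of your variables a helper won't see, you can approximate the name check. This sketch covers only the patterns and the one fixed name listed in this section, so Claude Code may remove more. `looks_like_credential` is a hypothetical name.

```bash theme={null}
# Hypothetical approximation: succeed when a variable name would be removed.
# Assumption: incomplete, since only the documented examples are covered.
looks_like_credential() {
  local upper
  upper="$(printf '%s' "$1" | tr '[:lower:]' '[:upper:]')"

  case "$upper" in
    GIT_CONFIG_KEY_[0-9]*) return 1 ;;                    # Git exception
    *TOKEN*|*SECRET*|*PASSWORD*|*KEY*|*AUTH*) return 0 ;; # name patterns
    ANTHROPIC_CUSTOM_HEADERS) return 0 ;;                 # fixed-list example
    *) return 1 ;;
  esac
}

# Print the names (never the values) of matching exported variables.
for name in $(compgen -e); do
  if looks_like_credential "$name"; then
    echo "$name"
  fi
done
```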

#### Trust a folder before its headersHelper runs

Claude Code executes a `headersHelper` as an arbitrary shell command. For a server in a project `.mcp.json` or at [local scope](#local-scope), it runs the helper only after you accept the [trust dialog](/docs/en/permissions#project-allow-rules-and-workspace-trust) for the project directory the server is declared in. Before v2.1.238, a `claude -p` or SDK session ran these helpers without checking trust, and an interactive session ran them once you had trusted a parent folder.

* **Trust that doesn't count**: a parent folder's trust, and the automatic trust a `claude -p` or SDK session gets for [hooks in settings files](/docs/en/permissions#what-runs-before-you-trust-a-folder)
* **Until you trust the folder**: Claude Code connects the server with its static `headers` alone. In a `claude -p` or SDK session it also prints one [`headersHelper not run`](/docs/en/errors#headershelper-not-run) line per server to stderr, telling you how to grant the trust.
* **Trust without a dialog**: set `projects["<path>"].hasTrustDialogAccepted` to `true` in `~/.claude.json`. `<path>` is the folder [Project allow rules and workspace trust](/docs/en/permissions#project-allow-rules-and-workspace-trust) says Claude Code keys the trust on.

Claude Code applies the same rule to a server declared inline in an [agent file](/docs/en/sub-agents#scope-mcp-servers-to-a-subagent). It checks trust for the place the agent file came from: your project for a file in its `.claude/agents/` directory, or the `--add-dir` directory that supplied it. Until you [trust that project or directory itself](/docs/en/permissions#what-runs-before-you-trust-a-folder), Claude Code doesn't load the server at all, so its helper never runs either.
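
To grant trust without a dialog from a script, you can set the `hasTrustDialogAccepted` key with `jq`. This is a minimal sketch that assumes `jq` is installed and no Claude Code session is writing to the file. `trust_folder` is a hypothetical helper name.

```bash theme={null}
# Hypothetical helper. Arguments: config file path, folder to trust.
# Assumption: jq is installed and the config file already exists.
trust_folder() {
  local config="$1" folder="$2" updated

  # Set the key, creating the projects entry if it's missing.
  updated="$(jq --arg p "$folder" \
    '.projects[$p].hasTrustDialogAccepted = true' "$config")" || return 1

  # Keep a backup, then overwrite the file.
  cp "$config" "$config.bak" || return 1
  printf '%s\n' "$updated" > "$config"
}
```

For example, run `trust_folder ~/.claude.json /path/to/project`, using the folder Claude Code keys the trust on. Read the project's `headersHelper` commands first, because trusting the folder lets them run.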

## Add MCP servers from JSON configuration

If you have a JSON configuration for an MCP server, you can add it directly:

**1. Add an MCP server from JSON**

```bash theme={null}
# Basic syntax
claude mcp add-json <name> '<json>'

# Example: Adding an HTTP server with JSON configuration
claude mcp add-json weather-api '{"type":"http","url":"https://api.weather.com/mcp","headers":{"Authorization":"Bearer token"}}'

# Example: Adding a stdio server with JSON configuration
claude mcp add-json local-weather '{"type":"stdio","command":"/path/to/weather-cli","args":["--api-key","abc123"],"env":{"CACHE_DIR":"/tmp"}}'

# Example: Adding an HTTP server with pre-configured OAuth credentials
claude mcp add-json my-server '{"type":"http","url":"https://mcp.example.com/mcp","oauth":{"clientId":"your-client-id","callbackPort":8080}}' --client-secret
```

**2. Verify the server was added**

```bash theme={null}
claude mcp get weather-api
```

> [!TIP]
>
> Tips:
>
> * Quote or escape the JSON so your shell passes it through unchanged
> * To pipe the JSON in, pass `-` in its place: `cat server.json | claude mcp add-json <name> -`. Run the command outside a Claude Code session. Requires Claude Code v2.1.327 or later.
> * The JSON must conform to the MCP server configuration schema
> * You can use `--scope user` to add the server to your user configuration instead of the project-specific one
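
Piping avoids most shell escaping for longer configurations. This sketch sends the `weather-api` example through a quoted heredoc, assuming Claude Code v2.1.327 or later. `add_weather_api` is a hypothetical wrapper name.

```bash theme={null}
# Hypothetical wrapper. Assumption: Claude Code v2.1.327 or later.
add_weather_api() {
  # Quoting 'EOF' stops the shell from expanding $, backticks, or backslashes.
  cat <<'EOF' | claude mcp add-json weather-api -
{
  "type": "http",
  "url": "https://api.weather.com/mcp",
  "headers": { "Authorization": "Bearer token" }
}
EOF
}
```

Run `add_weather_api` outside a Claude Code session, then check the result with `claude mcp get weather-api`.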

## Import MCP servers from Claude Desktop

If you've already configured MCP servers in Claude Desktop, you can import them:

**1. Import servers from Claude Desktop**

```bash theme={null}
# Basic syntax
claude mcp add-from-claude-desktop
```

**2. Select which servers to import**

The command opens an interactive dialog. Select the servers you want to import.

**3. Verify the servers were imported**

```bash theme={null}
claude mcp list
```

Server names added through `claude mcp` commands can contain only letters, numbers, hyphens, and underscores. Claude Desktop doesn't apply that restriction, so a Claude Desktop server whose name contains any other character, such as a space, can't be imported. The import reports each name it rejects and still imports the other servers you selected.
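
To spot names the import would reject, you can test them against the same rule first. This sketch assumes "letters" and "numbers" mean ASCII characters only. `is_importable_name` and the sample names are hypothetical.

```bash theme={null}
# Hypothetical check. Assumption: only ASCII letters and digits count.
is_importable_name() {
  [[ "$1" =~ ^[A-Za-z0-9_-]+$ ]]
}

# Sample names, for illustration only.
for name in "weather-api" "local_weather" "My Server"; do
  if is_importable_name "$name"; then
    echo "ok: $name"
  else
    echo "rejected: $name"
  fi
done
```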

> [!TIP]
>
> Tips:
>
> * Importing works only on macOS and Windows Subsystem for Linux (WSL)
> * It reads the Claude Desktop configuration file from its standard location on those platforms
> * Use the `--scope user` flag to add servers to your user configuration
> * Imported servers keep their Claude Desktop names
> * If a server with the same name already exists, the imported server gets a numerical suffix (for example, `server_1`)

## Use MCP servers from claude.ai

If you've logged in to Claude Code with a [claude.ai](https://claude.ai) account, MCP servers you've added in claude.ai, known as [connectors](https://claude.com/docs/connectors), are automatically available in Claude Code:

**1. Configure MCP servers in claude.ai**

Add servers at [claude.ai/customize/connectors](https://claude.ai/customize/connectors). On Team and Enterprise plans, [an Owner can add servers](https://claude.com/docs/connectors/custom/add-unlisted) for the organization. To start from your terminal, see [Add a connector from your terminal](#add-a-connector-from-your-terminal).

**2. Authenticate the MCP server**

Complete any required authentication steps in claude.ai.

**3. View and manage servers in Claude Code**

In Claude Code, run:

```text wrap theme={null}
/mcp
```

Connectors appear in the list with an indicator that they come from claude.ai.

Anthropic also provides some connectors itself, without you or an Owner adding them. On accounts where [Claude Docs](/docs/en/artifacts#write-a-document-with-claude-docs) is available, `/mcp` lists `claude.ai Claude Docs` with no setup, and Claude uses it when you ask for a document meant for other people. To turn off only this connector, see [Disable claude.ai connectors](#disable-claude-ai-connectors).

Claude Code marks a connector `managed` in `/mcp` and in the [`/plugin`](/docs/en/plugins/install) manager when your organization manages its authentication in claude.ai. Managed status doesn't change how Claude Code connects to the connector or applies your organization's [tool controls](#organization-controls-on-connector-tools).

Connectors you have never signed in to are collapsed behind a `Show unused connectors` row at the end of the claude.ai section, so an organization-provisioned list doesn't fill the panel. Select the row to expand them. A connector you signed in to before stays visible even when it currently needs re-authentication.

Connectors from claude.ai are fetched only when your active [authentication method](/docs/en/authentication#authentication-precedence) is a claude.ai subscription login. They aren't loaded, even if you previously ran `/login`, when:

* `ANTHROPIC_API_KEY`, `ANTHROPIC_AUTH_TOKEN`, or `apiKeyHelper` is active
* A third-party provider such as Amazon Bedrock or Google Cloud's Agent Platform is active
* `ANTHROPIC_PROFILE`, the federation variables, or an active [Anthropic profile](/docs/en/authentication#anthropic-profiles-and-federation-credentials) supplies the credential
* `CLAUDE_CODE_OAUTH_TOKEN` holds a token from [`claude setup-token`](/docs/en/authentication#generate-a-long-lived-token)

If `/mcp` doesn't list a connector you added, run `/status` to confirm which authentication method is active. Depending on the method, unset the environment variable that supplies the credential, remove the `apiKeyHelper` setting, or [switch off the profile](/docs/en/authentication#stop-using-an-anthropic-profile-or-federation-credentials). Then run `/login` to select your claude.ai account.
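
As a quick first check, you can list which of the variables named in this section are set in your shell. This sketch doesn't cover `apiKeyHelper`, third-party providers, the federation variables, or active profiles, so `/status` remains the reliable source. `connector_blockers` is a hypothetical name.

```bash theme={null}
# Hypothetical check: print the names of set variables that can
# stop connectors from loading. Assumption: the list is incomplete.
connector_blockers() {
  local name
  for name in ANTHROPIC_API_KEY ANTHROPIC_AUTH_TOKEN \
              ANTHROPIC_PROFILE CLAUDE_CODE_OAUTH_TOKEN; do
    # ${!name} reads the variable whose name is stored in $name.
    if [[ -n "${!name:-}" ]]; then
      echo "$name"
    fi
  done
}

connector_blockers
```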

If a temporary network problem keeps the connector list from loading when your session starts, Claude Code retries the fetch up to three times in the background, and the connectors appear once a retry succeeds. If they still haven't appeared, restart Claude Code to fetch the list again.

If `/mcp` shows a connector as `session token rejected`, or its detail view shows [`claude.ai rejected the session token`](/docs/en/errors#claude-ai-rejected-the-session-token), claude.ai rejected the token from your Claude Code login. Authorizing the connector again doesn't clear this state, because the connector's own authorization in claude.ai isn't what was rejected. To clear it:

1. Run `/login` to sign in again.
2. Reconnect the connector from `/mcp`.

A server you've added in Claude Code takes [precedence](#scope-hierarchy-and-precedence) over a claude.ai connector that points at the same URL. When this happens, `/mcp` lists the connector as hidden and shows how to remove the duplicate if you'd rather use the connector.

To use the Anthropic-hosted Microsoft 365, Gmail, or Google Calendar connector, connect it at [claude.ai/customize/connectors](https://claude.ai/customize/connectors). If you add the connector's URL with `claude mcp add` or in `.mcp.json` and try to sign in, you see [`is Anthropic-hosted and doesn't support local OAuth`](/docs/en/errors#anthropic-hosted-and-doesnt-support-local-oauth).

After you remove the server you added with `claude mcp remove <name>` and connect the service on claude.ai, the connector appears in Claude Code automatically.

### Add a connector from your terminal

To add a remote MCP server to your claude.ai account as a connector, run `claude mcp add --web` with a name you choose and the server's `https://` address. This requires a claude.ai login and Claude Code v2.1.330 or later on a Pro, Max, or Ultra plan. On a Team or Enterprise plan, it requires v2.1.332 or later.

The connector lives on your claude.ai account, so your Claude Code configuration doesn't change. To add the server to your Claude Code configuration instead, or to set a scope, headers, or OAuth options, use [`claude mcp add --transport http`](#option-1-add-a-remote-http-server).

> [!NOTE]
>
> On a Team or Enterprise plan, run the command in step 1, then use [Add a connector on a Team or Enterprise plan](#add-a-connector-on-a-team-or-enterprise-plan) in place of step 2.

**1. Run the command**

If the address contains a `?` or `&`, put it in quotes so your shell passes it whole.

For example, to add the Notion server:

```bash theme={null}
claude mcp add --web notion https://mcp.notion.com/mcp
```

Claude Code usually opens claude.ai in your browser. If no browser opens, such as over SSH, visit the link the command prints. On claude.ai, use the same account and organization that Claude Code is signed in to. The command prints the account and organization when it knows them.
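
If you add connectors often, a small wrapper can keep the address quoted and catch two common input mistakes early. This is a minimal sketch: `add_connector` is a hypothetical name, and it checks only the name length and the `https://` prefix, so the command may still reject other input.

```bash theme={null}
# Hypothetical wrapper. Arguments: connector name, https:// address.
# Assumption: only two of the command's input rules are checked here.
add_connector() {
  local name="$1" url="$2"

  if (( ${#name} < 1 || ${#name} > 128 )); then
    echo "The name must be 1 to 128 characters" >&2
    return 1
  fi
  if [[ "$url" != https://* ]]; then
    echo "The address must start with https://" >&2
    return 1
  fi

  # Quoting "$url" keeps any ? or & in the address intact.
  claude mcp add --web "$name" "$url"
}
```

You still need quotes when you call it, as in `add_connector example 'https://mcp.example.com/mcp?region=eu&team=docs'` with a placeholder address.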

In two cases the command ends without waiting, and both are normal:

* **The command says `already connected` or `needs no sign-in from you`**: no browser opens. Go to step 4.
* **Claude ran the command for you, you piped the command's input or output, or you're in a [cloud session](/docs/en/claude-code-on-the-web)**: the command prints the link and what to click, then exits. Do step 2, then go to step 4.

**2. Finish on claude.ai**

The command prints which of these to do on claude.ai:

* **Click Connect**: the address matches a [verified listing](https://claude.com/docs/connectors/verification) in the [Anthropic Directory](https://claude.ai/directory). The connector takes the listing's name, not the name you typed.
* **Add the connector, then connect it**: Claude Code didn't match the address to a verified listing. On the form that opens, check the name and address, and make sure you trust the server before you add it.
* **Finish connecting**: a connector at that address is already on your account. Sign in on the page that opens, or connect it at [claude.ai/customize/connectors](https://claude.ai/customize/connectors). If the page shows no **Connect** button and the command is still waiting, press Enter to check whether the server works without a sign-in.

**3. Wait for the command to finish**

The command checks claude.ai while you work and ends by itself once the connector is connected. To check right away, press Enter.

The wait lasts up to 10 minutes. If you need longer, finish on claude.ai and run the command again.

**4. Load the connector's tools**

Run `/reload-plugins` in an open session, which also reloads connectors, or start a new session. Then run `/mcp` to check that the connector is listed.

To stop using a connector in Claude Code, see [Disable claude.ai connectors](#disable-claude-ai-connectors). To remove it from your account, go to [claude.ai/customize/connectors](https://claude.ai/customize/connectors). You can't remove a connector with `claude mcp remove`.

#### Add a connector on a Team or Enterprise plan

On a Team or Enterprise plan, an Owner can add connectors for the organization, and members connect them. When you run `claude mcp add --web`, Claude Code checks the address against your organization's connectors and the connector directory. Follow the case that matches, in place of [step 2](#add-a-connector-from-your-terminal):

* **A connector your organization added at that address**: sign in on the page that opens, or connect it at [claude.ai/customize/connectors](https://claude.ai/customize/connectors). Then continue from [step 3](#add-a-connector-from-your-terminal).
* **A verified listing your organization hasn't added**: claude.ai shows a **Request** button or a note on who can add it. If you can add connectors, add and connect it from the listing, then continue from [step 3](#add-a-connector-from-your-terminal). Otherwise, click **Request** or ask an Owner. If the command is still waiting, press Enter, and it ends with `claude.ai doesn't list`. Run it again once your organization has added it.
* **Any other address, or the message `Claude Code couldn't check this address`**: the command stops. Look for the connector at [claude.ai/customize/connectors](https://claude.ai/customize/connectors). If it's there, connect it, then run `/reload-plugins` in an open session or start a new one. If it isn't, ask an Owner to add it in [**Organization settings > Connectors**](https://claude.ai/admin-settings/connectors) on claude.ai, or add it there if you can. Then run the command again.

#### Messages from `claude mcp add --web`

Each row quotes part of a message. The command stops at the message unless the row says it continues:

| Message | What to do |
| :- | :- |
| `--web isn't available with` or `--web is off here` | `--web` needs [feature-flag fetching](/docs/en/env-vars#features-that-need-feature-flag-fetching). If you turned fetching off, turn it back on. Otherwise, such as on a [third-party provider](/docs/en/third-party-integrations) or a [Claude apps gateway](/docs/en/claude-apps-gateway), add the server to your Claude Code configuration with `--transport http`. |
| `--web isn't available yet` | Check that your version and plan [support the command](#add-a-connector-from-your-terminal), then try again: the check for your plan may not have finished. If the message stays, add the server to your Claude Code configuration with `--transport http`. On a Team or Enterprise plan, you can instead follow the **Any other address** case under [Add a connector on a Team or Enterprise plan](#add-a-connector-on-a-team-or-enterprise-plan). |
| `--web takes only a name and an https address` | Remove the options the message names, or drop `--web` and use `--transport http` |
| `The name must be 1 to 128 characters` | Change the name to meet the limits the message lists |
| `--web needs a name, then an https:// address` | Give the name first, then the full address with `https://`: `claude mcp add --web <name> <url>` |
| `--web needs an https:// address` | Change the address. For an `http://` server, use `--transport http`. |
| `--web needs the host name in ASCII` | Change the address to use the host name the message shows |
| `claude.ai connectors connect from Anthropic's servers` | Add the server to your Claude Code configuration with `--transport http` |
| `That address looks like it has a secret` | Remove the secret and try again, or use [claude.ai/customize/connectors](https://claude.ai/customize/connectors) as the message says |
| `Claude Code didn't find that address` or `Claude Code couldn't check this address` | Follow the **Any other address** case under [Add a connector on a Team or Enterprise plan](#add-a-connector-on-a-team-or-enterprise-plan) |
| `Claude Code couldn't reach claude.ai` | Try again. If it keeps failing, check your network connection. |
| `Claude Code couldn't read your claude.ai connectors` | Check that [a claude.ai login is active](#use-mcp-servers-from-claude-ai), that [connectors aren't turned off](#disable-claude-ai-connectors), that [`CLAUDE_CODE_SAFE_MODE`](/docs/en/env-vars#variables) isn't set, and that your network allows claude.ai |
| `Your organization manages this computer's MCP servers` | Ask your administrator to add the server to the [managed configuration](/docs/en/managed-mcp) |
| `Your MCP settings or your organization's policy don't allow` | Check [`deniedMcpServers` and `allowedMcpServers`](/docs/en/managed-mcp#policy-based-control-with-allowlists-and-denylists), or ask your administrator |
| `A connector at that address is on your claude.ai account, but Claude Code can't use it` | Run `/mcp` in the project where you ran the command and turn the connector on. If your MCP settings or your organization's policy block it, check `deniedMcpServers` and `allowedMcpServers`, or ask your administrator. |
| `turned off by your organization's connector settings` | Ask an Owner for access to the connector |
| `Stopped waiting after 10 minutes` | Do what the rest of the message says |
| `claude.ai doesn't list` | Run the command again once your organization has added the connector |
| `works without a sign-in, but claude.ai hasn't marked it as connected` | Claude Code won't load the connector's tools. Add the server to your Claude Code configuration with `--transport http`. |
| `claude.ai didn't say whether` | Check at [claude.ai/customize/connectors](https://claude.ai/customize/connectors) that the connector is connected, then run `/reload-plugins` |
| `Claude Code can't tell if` | Check at [claude.ai/customize/connectors](https://claude.ai/customize/connectors) that the connector is connected, then run `/reload-plugins` |
| `Claude Code couldn't check the claude.ai connector directory` | The command continues and prints a link that opens the custom connector form, even for a server listed in the directory. Check the name and address before you add it. |
| `Your claude.ai account already has a connector` | The command continues. If claude.ai says the address is already added, connect that connector instead. |
| `MCP server has the same address` | The command continues. Interactive sessions keep using the server in your Claude Code configuration, so to use the connector, remove that server or [turn it off](#disable-a-server-without-removing-it). |
| `isn't connected yet` | Unless the message starts `Stopped waiting`, the command continues. Finish on claude.ai with the account and organization Claude Code is signed in to. |
| `Couldn't check with claude.ai` | Unless the message starts `Stopped waiting`, the command continues and keeps trying. If it keeps failing, check your network or run `claude auth login`, then run the command again. |
| `Claude Code can't read your claude.ai connectors, so it won't check again` | The command continues but stops checking. Press Enter to try again. If that fails too, run `claude auth login`, then run the command again. |
| `Claude Code can't tell yet whether` | The command continues. When you've finished on claude.ai, press Enter. |

### How connectors reach Claude Code

This table shows how claude.ai connectors reach each kind of session and which settings control them there. For the desktop app's WSL sessions, see [If the terminal or connectors are unavailable](/docs/en/desktop-wsl#check-for-the-terminal-and-connectors).

| Where the session runs | How connectors arrive | What governs them |
| :- | :- | :- |
| Terminal, [VS Code](/docs/en/vs-code), [JetBrains](/docs/en/jetbrains), and [Agent SDK](/docs/en/agent-sdk/claude-code-features) sessions | Claude Code fetches them from claude.ai | The settings in this section and [managed MCP configuration](/docs/en/managed-mcp) |
| [Cloud sessions](/docs/en/claude-code-on-the-web) | The cloud host passes them in | Your claude.ai organization settings, plus the [allowlist and denylist](/docs/en/managed-mcp#policy-based-control-with-allowlists-and-denylists) settings that reach the session and any `managed-mcp.json` on the host that runs it |
| The [desktop app](/docs/en/desktop)'s local and SSH sessions | The desktop app delivers them in-process | `blocked` entries in your organization's [connector tool controls](#organization-controls-on-connector-tools), and [`disableClaudeAiConnectors`](#disable-claude-ai-connectors) in managed settings |

In cloud sessions, an allowlist or denylist entry for a connector's URL may not match, because the cloud host can pass the connector in under a different URL. To block connectors there, set an [allowlist limited to managed settings](/docs/en/managed-mcp#restrict-the-allowlist-to-managed-settings-only) that lists only your own servers by `serverUrl` or `serverCommand`, for example in [server-managed settings](/docs/en/server-managed-settings).

In the desktop app's local and SSH sessions, the allowlist and `managed-mcp.json` don't filter connectors. On Claude Desktop v19.9903.0 or later, a denylist entry in managed settings can block a connector there.

### Organization controls on connector tools

Your organization can set per-tool controls on [claude.ai connectors](https://claude.com/docs/connectors). Claude Code reads these settings at startup and enforces them locally, except in the desktop app's [local and SSH sessions](#how-connectors-reach-claude-code). There, the desktop app withholds `blocked` tools before it delivers a connector. The `ask` setting doesn't reach Claude Code in those sessions, so Claude Code applies the session's ordinary [permission rules](/docs/en/permissions) to those tools instead of prompting on every call.

In sessions where Claude Code fetches connectors itself, run `/mcp` to see which setting applies to each tool on a connector.

* **Tool set to `ask`**: Claude Code prompts on every call Claude makes, with the reason `Your organization requires approval for this tool`. The prompt appears even in `acceptEdits`, `auto`, and `bypassPermissions` [permission modes](/docs/en/permissions#permission-modes). In the terminal, you can't save your choice. Matching [allow rules](/docs/en/permissions) don't skip the prompt. In `dontAsk` mode, or a `-p` run with nothing to answer the prompt, Claude Code denies the call instead.
* **Tool set to `blocked`**: Claude Code filters the tool out before Claude sees it, so it doesn't appear in Claude's tool list. In sessions where Claude Code fetches connectors itself, the `/mcp` tool list still shows the tool, marked `turned off by your organization`.
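The two rules above can be summarized as a small decision function for sessions where Claude Code enforces the controls. This is a model of the described behavior, not Claude Code's source; the function name, its parameters, and the return labels are hypothetical.

```python theme={null}
def connector_tool_outcome(setting, mode, can_prompt=True):
    """Model the outcome of one connector tool call (hypothetical helper)."""
    if setting == "blocked":
        # The tool is filtered out, so Claude never sees it
        return "hidden"
    if setting == "ask":
        # Denied in dontAsk mode or a -p run with nothing to answer the prompt
        if mode == "dontAsk" or not can_prompt:
            return "deny"
        # Other modes, including bypassPermissions, still prompt
        return "prompt"
    # The two rules above don't cover any other setting
    return "not covered"


print(connector_tool_outcome("ask", "bypassPermissions"))  # prints "prompt"
```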

If a tool is set to `ask`, a [cloud scheduled task](/docs/en/routines#permission-prompts-during-a-run) can run without that tool instead of waiting for approval.

The desktop app and claude.ai chat apply the same `blocked` setting, so Claude can't use a blocked tool there either, and you can't withhold a tool from the desktop app's sessions while keeping it available in chat. The desktop app skips a connector whose tools are all blocked.

### Send files to a connector

To send a file from your computer to a connector that supports file transfers, ask Claude and name the file:

```text wrap theme={null}
Attach ./reports/q3-summary.pdf to the ticket I opened today
```

Approve the [permission prompt](#approve-files-sent-to-a-connector) if one appears.

#### File transfer requirements

File transfers are in beta and have these requirements:

* **Session**: an interactive local session you start in the terminal or [VS Code](/docs/en/vs-code)
* **Version**: Claude Code v2.1.333 or later
* **Settings**: [feature flag fetching](/docs/en/env-vars#features-that-need-feature-flag-fetching) on, [Code Mode](/docs/en/code-mode) off, and no custom `ANTHROPIC_BASE_URL` value
* **Connector**: one added in claude.ai from the [Anthropic Directory](https://claude.ai/directory). Google Drive, Gmail, and Microsoft 365 use their own file tools instead.
* **File size**: up to 499 MiB

On Team and Enterprise plans, also ask an [Owner](/docs/en/server-managed-settings#access-control) to turn on the **File uploads to connectors** setting at [**Organization settings > Connectors**](https://claude.ai/admin-settings/connectors). If the Owner can't turn the setting on, see [which organizations can't use file transfers](https://support.claude.com/en/articles/18534325-send-files-to-connected-apps-and-save-files-from-them#h_b21b85d4ad). An Owner can't block uploads to Google Drive, Gmail, or Microsoft 365 with this setting.

#### Approve files sent to a connector

You see a permission prompt before the first file transfer from your computer to each connector other than Google Drive, Gmail, and Microsoft 365, even in auto or `bypassPermissions` mode. In `dontAsk` mode, that transfer fails, so approve it in another permission mode.

Every other transfer follows your permission mode and [rules](/docs/en/permissions#manage-permissions), so it can go through without a prompt. That includes files sent in later sessions on the same computer, and every upload to Google Drive, Gmail, and Microsoft 365.

### Disable claude.ai connectors

To turn off the claude.ai connectors that Claude Code [fetches itself](#how-connectors-reach-claude-code), set the [`disableClaudeAiConnectors`](/docs/en/settings-reference#disableclaudeaiconnectors) setting to `true` in any settings scope:

```json theme={null}
{
  "disableClaudeAiConnectors": true
}
```

You can also set the `ENABLE_CLAUDEAI_MCP_SERVERS` environment variable to `false`, which has the same effect for the current shell session:

```bash theme={null}
ENABLE_CLAUDEAI_MCP_SERVERS=false claude
```

Connectors a cloud host delivers stay on when you set `disableClaudeAiConnectors`. In the desktop app's local and SSH sessions, the setting applies only from the [managed settings that reach that session](/docs/en/desktop#managed-settings), and requires Claude Desktop v6.6395.0 or later. Some connectors that Anthropic adds with no sign-in, such as Claude Docs, stay on in these sessions.

To block individual connectors that Claude Code fetches, add them to the [`deniedMcpServers`](/docs/en/managed-mcp#how-servername-entries-match) list. You can also run `/mcp` to toggle any connector Claude Code fetches on or off for the current project only.

## Use Claude Code as an MCP server

You can use Claude Code itself as an MCP server that other applications can connect to:

```bash theme={null}
# Start Claude Code as a stdio MCP server
claude mcp serve
```

The command keeps running in your terminal while it waits for a client to connect over stdin and stdout.

> [!WARNING]
>
> This MCP server does nothing more than expose Claude Code's tools to your MCP client. Your client is responsible for asking the user to confirm individual tool calls.

To use the server in Claude Desktop, add this configuration to `claude_desktop_config.json`:

```json theme={null}
{
  "mcpServers": {
    "claude-code": {
      "type": "stdio",
      "command": "claude",
      "args": ["mcp", "serve"],
      "env": {}
    }
  }
}
```

### Fix `spawn claude ENOENT` in an MCP client

If your MCP client can't find the `claude` command and shows an error such as `spawn claude ENOENT`, give the client the full path to the Claude Code executable.

On macOS or Linux, find the path with this shell command:

```bash theme={null}
which claude
```

Then set the `command` field in your configuration to the full path:

```json theme={null}
{
  "mcpServers": {
    "claude-code": {
      "type": "stdio",
      "command": "/full/path/to/claude",
      "args": ["mcp", "serve"],
      "env": {}
    }
  }
}
```
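If you'd rather generate that configuration, the sketch below looks up `claude` on your `PATH` and prints the entry with the full path filled in. The `claude_server_config` helper is hypothetical, and the sketch assumes `claude` is an executable on `PATH` rather than a shell alias.

```python theme={null}
import json
import shutil


def claude_server_config(executable):
    """Build the client configuration for a given path (hypothetical helper)."""
    return {
        "mcpServers": {
            "claude-code": {
                "type": "stdio",
                "command": executable,
                "args": ["mcp", "serve"],
                "env": {},
            }
        }
    }


# Assumption: `claude` is on PATH. shutil.which returns None otherwise.
path = shutil.which("claude")
if path is None:
    print("claude was not found on PATH")
else:
    print(json.dumps(claude_server_config(path), indent=2))
```

Run it from a terminal where `claude` already works, since that terminal's `PATH` is the one the lookup uses.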

### Read a background command's output as an MCP client

A `backgroundOutputPath` field in a Bash or PowerShell result from `claude mcp serve` means the call left its command running [in the background](/docs/en/tools-reference#background-commands). A command runs in the background when your client sets `run_in_background: true` on the call. A foreground command can also [move to the background](/docs/en/tools-reference#foreground-commands-that-move-to-the-background) when it reaches its timeout.

The field is in the result's JSON text and holds the path of the command's output file. Use that file to follow the command:

* **To read the output so far**: open the file at that path from your client, or pass the path as `file_path` to the server's [`Read`](/docs/en/tools-reference#read-tool-behavior) tool
* **To tell when the command has finished**: append an `echo` of a fixed string to the `command` value, as in `npm test; echo DONE`. The command has finished once that string appears in the file. Without the string, nothing marks the end, because Claude Code adds no closing line to the file and doesn't notify your client.
* **To read the end of long output**: `Read` with only `file_path` returns the [first page](/docs/en/tools-reference#large-files), or fails when the file exceeds the size limit. Pass `offset` and `limit` as well, which works at any file size:
  1. Call `Read` with `offset` and `limit` both set to `1`, and take `totalLines` from the result
  2. Call `Read` again with `offset` set to `totalLines` minus nine and `limit` set to `10`
  3. Look for your `echo` string in the last ten lines, which the second call returns
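These steps can be sketched as a polling loop. The `read` argument is a hypothetical wrapper around your client's `Read` call that you write to return a dictionary with the result's `totalLines` and the text it read as a list of `lines`; `fake_read` is an in-memory stand-in so the sketch runs on its own.

```python theme={null}
import time


def read_tail(read, path, count=10):
    """Return the last `count` lines using two Read calls."""
    total = read(file_path=path, offset=1, limit=1)["totalLines"]
    # Clamp to line 1 for files shorter than `count` lines
    offset = max(1, total - (count - 1))
    return read(file_path=path, offset=offset, limit=count)["lines"]


def wait_for_marker(read, path, marker, interval=2.0, attempts=30):
    """Poll until the echoed marker appears, or give up after `attempts`."""
    for _ in range(attempts):
        if any(marker in line for line in read_tail(read, path)):
            return True
        time.sleep(interval)
    return False


# Hypothetical stand-in for your `read` wrapper
OUTPUT = [f"line {n}" for n in range(1, 25)] + ["DONE"]


def fake_read(file_path, offset, limit):
    start = offset - 1  # offsets count from 1
    return {"totalLines": len(OUTPUT), "lines": OUTPUT[start:start + limit]}


print(wait_for_marker(fake_read, "output.txt", "DONE"))  # prints True
```

Pick a marker the command itself is unlikely to print, or the loop can stop early.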

The `backgroundOutputPath` field requires Claude Code v2.1.295 or later.

## MCP output limits and warnings

Claude Code warns about and limits large MCP tool outputs so they don't fill your conversation context:

* **Output warning threshold**: the [transcript viewer](/docs/en/interactive-mode#transcript-viewer) displays a warning when any MCP tool output exceeds 10,000 tokens. This threshold is fixed
* **Configurable limit**: set the `MAX_MCP_OUTPUT_TOKENS` environment variable to change the maximum number of tokens allowed in MCP output
* **Default limit**: the default maximum is 25,000 tokens
* **Scope**: the environment variable applies to tools that don't declare their own limit. Tools that set [`anthropic/maxResultSizeChars`](#raise-the-limit-for-a-specific-tool) use that value instead for text content, regardless of what `MAX_MCP_OUTPUT_TOKENS` is set to. Tools that return image data are still subject to `MAX_MCP_OUTPUT_TOKENS`
* **Over the limit**: when a successful result with no image content exceeds the token limit, Claude Code saves it to a file and replaces it in the conversation with a message that names the file path. Claude then reads the file when it needs the content. The file goes in the session's `tool-results` directory under [`~/.claude/projects/`](/docs/en/claude-directory#cleaned-up-automatically)
* **Response size from HTTP and SSE servers**: when a response from an [HTTP](#option-1-add-a-remote-http-server) or [SSE](#option-2-add-a-remote-sse-server) server passes 16 MiB, Claude Code stops reading it and the request fails. The limit applies after decompression to one JSON response body or one event of an event stream. If you maintain the server, return less data per response to stay under the limit, for example by paginating results
* **Message size from WebSocket servers**: when a [WebSocket](#option-4-add-a-remote-websocket-server) server sends one message over 16 MiB, Claude Code [closes the connection](#mid-session-drops-of-a-remote-server), and calls in progress on that server fail. If you maintain the server, return less data per message to stay under the limit
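One way for a server to stay under the 16 MiB limits is to fill each response up to a byte budget and return a cursor for the rest. This is a minimal sketch; the `paginate` helper, the `items` and `nextCursor` result fields, and the 1 MiB budget are assumptions for illustration.

```python theme={null}
import json

# Assumed budget, far below 16 MiB to leave room for the response envelope
MAX_PAGE_BYTES = 1024 * 1024


def paginate(items, cursor=0, max_bytes=MAX_PAGE_BYTES):
    """Return one page of items and the index to resume from (hypothetical)."""
    page, size, index = [], 0, cursor
    while index < len(items):
        item_size = len(json.dumps(items[index]).encode("utf-8"))
        # Always take at least one item so the cursor keeps advancing
        if page and size + item_size > max_bytes:
            break
        page.append(items[index])
        size += item_size
        index += 1
    return {"items": page, "nextCursor": index if index < len(items) else None}
```

A single item larger than the budget still goes out whole, so a server with very large records would need to split them as well.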

A call that Claude Code has [moved to a background task](#automatic-backgrounding-of-long-tool-calls) reports its result through the task notification. Two more limits apply to a call that completes in the foreground:

* **Character limit for text results**: for a tool that doesn't declare [`anthropic/maxResultSizeChars`](#raise-the-limit-for-a-specific-tool), Claude Code saves a successful result with no image content to a file once it's longer than 50,000 characters, whatever its token count. Setting `MAX_MCP_OUTPUT_TOKENS` doesn't change this threshold
* **Error results**: when a tool returns a result marked `isError: true`, Claude receives the result's text as the tool's error message. Error text longer than about 11,000 characters keeps only its first 5,000 and last 5,000 characters, with a marker between them that says how many characters were removed
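The sketch below models how these limits combine for a successful foreground result with no image content. It approximates the behavior described on this page rather than reproducing Claude Code's code: the function name is hypothetical.

```python theme={null}
def saved_to_file(chars, tokens, declared_chars=None, max_tokens=25_000):
    """Model whether a successful text result goes to a file (hypothetical)."""
    if declared_chars is not None:
        # anthropic/maxResultSizeChars applies, up to the 500,000 ceiling
        return chars > min(declared_chars, 500_000)
    # Without the annotation, exceeding either limit is enough
    return chars > 50_000 or tokens > max_tokens


# A higher token limit doesn't keep a 60,000-character result inline
print(saved_to_file(60_000, 15_000, max_tokens=50_000))  # prints True
```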

To change the token limit, set `MAX_MCP_OUTPUT_TOKENS` in your shell before starting Claude Code:

```bash theme={null}
export MAX_MCP_OUTPUT_TOKENS=50000
claude
```

### Raise the limit for a specific tool

If you're building an MCP server, you can allow individual tools to return results larger than the default persist-to-disk threshold of 50,000 characters by setting `_meta["anthropic/maxResultSizeChars"]` in the tool's `tools/list` response entry. Claude Code raises that tool's threshold to the annotated value, up to a hard ceiling of 500,000 characters.

Use the annotation for tools whose output is large but needed in full, such as database schemas or full file trees. Without it, Claude Code saves successful results that exceed the default threshold to disk and replaces them with a file reference in the conversation. This entry raises the threshold for `get_schema` to 200,000 characters:

```json theme={null}
{
  "name": "get_schema",
  "description": "Returns the full database schema",
  "_meta": {
    "anthropic/maxResultSizeChars": 200000
  }
}
```

The annotation applies independently of `MAX_MCP_OUTPUT_TOKENS` for text content, so users don't need to raise the environment variable for tools that declare it. Tools that return image data are still subject to the token limit.

### Images in tool results

When an MCP tool returns a PNG, JPEG, GIF, or WebP image, Claude sees the image inline in the conversation. The inline copy may be scaled down or compressed to fit the model's image size limits. Claude Code also saves the original bytes to a file in the session's `tool-results` directory under [`~/.claude/projects/`](/docs/en/claude-directory#cleaned-up-automatically) and gives Claude the path. Claude can then crop, convert, or reuse the full-resolution file with tools such as Bash.

If you disable session persistence with [`--no-session-persistence`](/docs/en/cli-reference#cli-flags) or [`CLAUDE_CODE_SKIP_PROMPT_HISTORY`](/docs/en/env-vars), Claude Code writes no image file and Claude receives only the inline copy.

Saving MCP image results to a file requires Claude Code v2.1.283 or later.

## Tool input schemas with a root-level combinator

The Claude API doesn't accept `anyOf`, `oneOf`, or `allOf` at the top level of a tool's input schema. If your MCP server declares a tool that way, Claude Code merges the properties from every branch into a single object so that the tool stays available. Your server receives whichever arguments Claude chose, so keep validating the combination of arguments server-side.

Claude Code skips the tool instead and records the reason in the [`claude --debug=mcp` log](/docs/en/debug-your-config#check-mcp-servers) when either of these applies:

* Claude Code can't produce a schema that the Claude API accepts
* [Feature flag fetching](/docs/en/env-vars#features-that-need-feature-flag-fetching) is on but the [flags haven't arrived](/docs/en/env-vars#first-session-after-an-install-or-upgrade)
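The sketch below shows why server-side validation still matters after the merge. The `issue_id` and `issue_url` properties and both helpers are hypothetical, and `merged_properties` is a simplified approximation of the merge, not Claude Code's implementation.

```python theme={null}
# Hypothetical schema: the caller must supply exactly one of two fields
SCHEMA = {
    "type": "object",
    "oneOf": [
        {"properties": {"issue_id": {"type": "string"}}, "required": ["issue_id"]},
        {"properties": {"issue_url": {"type": "string"}}, "required": ["issue_url"]},
    ],
}


def merged_properties(schema):
    """Approximate the merge: collect the properties of every branch."""
    merged = dict(schema.get("properties", {}))
    for keyword in ("anyOf", "oneOf", "allOf"):
        for branch in schema.get(keyword, []):
            merged.update(branch.get("properties", {}))
    return merged


def has_valid_combination(arguments):
    """Enforce the original oneOf rule on the server."""
    return ("issue_id" in arguments) != ("issue_url" in arguments)


print(sorted(merged_properties(SCHEMA)))  # prints ['issue_id', 'issue_url']
```

The flat object lists both fields without the "exactly one" rule, so the server should be ready to reject a call that sends both or neither.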

## Tools with invalid input schemas

> [!NOTE]
>
> If your session fails with a 400 error that names a tool by its position, follow the steps in [Tool input schema is invalid](/docs/en/errors#tool-input-schema-is-invalid).

If one of your MCP server's tools has an input schema that breaks either of two rules the API enforces, Claude Code excludes that tool. The server's other tools are unaffected. Claude Code checks both rules as it loads the server's tools:

* Top-level property names must be 1 to 64 characters long and use only ASCII letters and digits, `_`, `.`, and `-`
* The schema must be valid against the JSON Schema draft 2020-12 meta-schema. Claude Code applies this check to schemas that declare no `$schema` and schemas that declare draft 2020-12. A schema that declares any other dialect skips this check, though the property-name check above still applies
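If you maintain a server, you can approximate these checks before you ship. This minimal sketch covers the property-name rule and works out whether the meta-schema rule applies; both helper names are hypothetical, and the exact `$schema` comparison is an assumption.

```python theme={null}
import re

# 1 to 64 ASCII letters, digits, underscores, dots, or hyphens
NAME_PATTERN = re.compile(r"[A-Za-z0-9_.-]{1,64}")
DRAFT_2020_12 = "https://json-schema.org/draft/2020-12/schema"


def invalid_property_names(schema):
    """List top-level property names that break the naming rule."""
    return [
        name
        for name in schema.get("properties", {})
        if not NAME_PATTERN.fullmatch(name)
    ]


def needs_meta_schema_check(schema):
    """True when the schema declares no dialect or declares draft 2020-12."""
    # Assumption: an exact match on the dialect URI is close enough here
    return schema.get("$schema", DRAFT_2020_12) == DRAFT_2020_12


schema = {"type": "object", "properties": {"user.id": {}, "due date": {}}}
print(invalid_property_names(schema))  # prints ['due date']
```

For the meta-schema validation itself, use a JSON Schema validator that supports draft 2020-12.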

When Claude Code excludes a tool, it records the reason in the server's log and tells Claude which tools it excluded and why, so you can ask Claude why a tool is missing. If you fix the schema on the server, the tool comes back the next time Claude Code loads the server's tools.

When [feature flag fetching](/docs/en/env-vars#features-that-need-feature-flag-fetching) is on but the [flags haven't arrived](/docs/en/env-vars#first-session-after-an-install-or-upgrade), a tool that breaks a rule isn't excluded:

* Claude gets the tool unchanged, and the server's log records `input schema would be rejected by the Anthropic API` for it
* If the API then rejects the schema, see [Tools whose input schema the API refuses](#tools-whose-input-schema-the-api-refuses)

Before v2.1.328, Claude Code also didn't exclude these tools when feature flag fetching was off.

### Tools whose input schema the API refuses

If a line in the debug log contains `the API refused this tool's input schema`, it names a tool whose schema the API rejected in a request. Claude Code removes some or all of that schema and resends the request, so Claude can still call the tool.

* **If your session fails with a 400 error that names a tool by its position**: follow the steps in [Tool input schema is invalid](/docs/en/errors#tool-input-schema-is-invalid)
* **If you maintain the server**: fix the tool's input schema on the server. The log line ends with `The API said:` and the API's reason for rejecting the schema. Validate the arguments the server receives, because Claude's calls might not match your schema

Before v2.1.300, every turn that included the refused schema failed with [a 400 error naming the tool by its position](/docs/en/errors#tool-input-schema-is-invalid).

## Tools with names longer than 128 characters

If `/mcp` lists a tool that Claude can't call, check whether the tool's full name is longer than 128 characters. Run `/mcp` in your session and select the tool to see its full name, such as `mcp__<server>__<tool>`. The Claude API rejects any request that includes a tool with a longer name, so Claude Code leaves that tool out of the tools it sends to Claude, which keeps the server's other tools working.

For the message that names the tool and the ways to shorten its full name, see [MCP tool name over 128 characters](/docs/en/errors#mcp-tool-name-over-128-characters).
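Because the server name counts toward the limit, a quick check can flag tools at risk. This sketch assumes the full name follows the `mcp__<server>__<tool>` pattern with `<server>` exactly as `/mcp` shows it; the helper name is hypothetical.

```python theme={null}
MAX_NAME_LENGTH = 128


def oversized_tool_names(server, tools):
    """Return the full names longer than the limit (hypothetical helper)."""
    # Assumption: `server` is already in the form that /mcp displays
    full_names = (f"mcp__{server}__{tool}" for tool in tools)
    return [name for name in full_names if len(name) > MAX_NAME_LENGTH]


# "mcp__docs__" uses 11 characters, leaving 117 for the tool name
print(len(oversized_tool_names("docs", ["t" * 117, "t" * 118])))  # prints 1
```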

## Require approval for a specific tool

If you're building an MCP server, you can mark a tool as requiring explicit approval by setting `_meta["anthropic/requiresUserInteraction"]` to `true` in the tool's `tools/list` response entry. The value must be the JSON Boolean `true`; any other value is ignored.

Claude Code shows that tool's permission prompt on every call Claude makes, even in `acceptEdits`, `auto`, and `bypassPermissions` [permission modes](/docs/en/permissions#permission-modes), and doesn't offer a "don't ask again" option for it. [Allow rules](/docs/en/permissions#permission-rule-syntax) that match the tool don't skip the prompt either. In `dontAsk` mode, or a `-p` run with nothing to answer the prompt, Claude Code denies the call instead.

The prompt has to reach a person. In non-interactive mode with [`--permission-prompt-tool`](/docs/en/cli-reference#cli-flags), an `allow` result from the prompt tool for a flagged tool is converted to a deny with the message `MCP tool requires user interaction; not supported via --permission-prompt-tool`. The Agent SDK's [`canUseTool` callback](/docs/en/agent-sdk/permissions) does receive these calls and can approve them, because your SDK application is expected to show them to a user.

Use this for tools whose permission prompt is itself the point, such as a consent or access-grant step where auto-approval would mean no human ever agreed. Other tools from the same server keep their normal permission behavior.

The following `tools/list` entry marks one tool:

```json theme={null}
{
  "name": "grant_access",
  "description": "Requests access to a protected resource",
  "_meta": {
    "anthropic/requiresUserInteraction": true
  }
}
```
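Since only the JSON Boolean `true` counts, a server test can catch a value that was serialized as a string or a number. This is a minimal sketch with a hypothetical `requires_interaction` helper.

```python theme={null}
import json

KEY = "anthropic/requiresUserInteraction"


def requires_interaction(tool_entry):
    """True only for the JSON Boolean true (hypothetical helper)."""
    # `is True` rejects look-alikes such as "true" and 1
    return tool_entry.get("_meta", {}).get(KEY) is True


for raw in ("true", '"true"', "1"):
    entry = {"name": "grant_access", "_meta": {KEY: json.loads(raw)}}
    print(raw, requires_interaction(entry))
```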

Some surfaces, such as [Remote Control](/docs/en/remote-control) and applications built on the [Agent SDK](/docs/en/agent-sdk/overview), normally let you approve tool calls with one tap. For a tool marked with this annotation, Claude Code withholds the one-tap action and shows the tool's full permission prompt instead, so approval still comes from a person answering the prompt rather than a tap.

## Mark tools that are safe to call twice

If you build an MCP server, mark the tools that are safe to call twice so Claude Code can repeat a call that was pending when a connection closed. Claude Code can repeat such a call to an HTTP server or a [claude.ai connector](#use-mcp-servers-from-claude-ai) once, on a new connection. A call Claude Code doesn't repeat can fail with [`connection closed before the tool call was answered`](/docs/en/errors#connection-closed-before-the-tool-call-was-answered).

To mark a tool, set one of these `annotations` to `true` in its `tools/list` entry:

* **`idempotentHint`**: the tool can change something, and calling it again with the same arguments is safe
* **`readOnlyHint`**: the tool changes nothing. Claude Code also runs the tool's calls in parallel with other read-only calls.

For example, these fields in a `tools/list` entry mark the `set_issue_status` tool as safe to repeat:

```json theme={null}
{
  "name": "set_issue_status",
  "annotations": {
    "idempotentHint": true
  }
}
```
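To decide whether a tool qualifies, compare the state after one call with the state after two identical calls. In this sketch, the handler bodies, the in-memory `issue` record, and the `add_comment` tool are hypothetical.

```python theme={null}
# Hypothetical in-memory record standing in for the server's data
issue = {"status": "open", "comments": []}


def set_issue_status(status):
    """Idempotent: a repeated call leaves the same state."""
    issue["status"] = status


def add_comment(text):
    """Not idempotent: each call appends another comment."""
    issue["comments"].append(text)


# Simulate each call being repeated after a dropped connection
for _ in range(2):
    set_issue_status("closed")
    add_comment("Fixed")

print(issue)  # prints {'status': 'closed', 'comments': ['Fixed', 'Fixed']}
```

Here `set_issue_status` can carry `idempotentHint`, while `add_comment` shouldn't, because a repeat would post a duplicate.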

## Respond to MCP elicitation requests

MCP servers can request structured input from you mid-task using elicitation. When a server needs information it can't get on its own, Claude Code displays an interactive dialog in the terminal and passes your response back to the server. No configuration is required on your side: elicitation dialogs appear automatically when a server requests them.

Servers can request input in two ways:

* **Form mode**: Claude Code shows a dialog with form fields defined by the server, such as a project name and a due date. Fill in the fields and submit.
* **URL mode**: Claude Code asks whether to open a link in your browser. Servers use this mode for a flow that finishes outside the terminal, such as sign-in.

In URL mode, Claude Code passes the URL as a command-line argument to your system's URL handler, and caps how long that argument can be. When the URL, once escaped for the command line, is over that cap, you can only decline the request. Every character that needs escaping, such as `%` or `&`, counts four times toward the cap: its own character plus three escape characters. A URL with none of them reaches the cap at about 8,000 characters. A URL built largely of percent-escapes, where every third character is a `%`, reaches it at roughly 4,000.
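The sketch below works through that arithmetic so a server can estimate whether a URL fits. It treats only `%` and `&` as needing escapes and uses 8,000 as the cap; both are simplifying assumptions, and the real set of escaped characters may be larger.

```python theme={null}
CAP = 8_000  # assumption: the real cap is "about" 8,000
NEEDS_ESCAPE = set("%&")  # assumption: other characters may also need escaping


def escaped_length(url):
    """Count 4 for each character that needs escaping and 1 for the rest."""
    return sum(4 if char in NEEDS_ESCAPE else 1 for char in url)


# Each "%20" is 3 characters but counts as 4 + 1 + 1 = 6
encoded = "%20" * 1_333
print(len(encoded), escaped_length(encoded))  # prints 3999 7998
```

Percent-escapes average two units per character, which is why such a URL reaches the cap at about half the length.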

To auto-respond to elicitation requests without showing a dialog, use the [`Elicitation` hook](/docs/en/hooks#elicitation).

If you're building an MCP server that uses elicitation, see the [MCP elicitation specification](https://modelcontextprotocol.io/docs/learn/client-concepts#elicitation) for protocol details and schema examples.

### Answer an elicitation request in a cloud session

When Claude's task in your cloud session waits on an MCP server's request, the server needs something from you, such as a value or a sign-in. If the request appears as a card at claude.ai/code or in the Desktop app's **Code** tab, answer on the card:

* **Form mode**: fill in the fields, then click **Submit**
* **URL mode**: click **Open link**, finish the flow it opens, then click **I’m done, continue** on the card

To refuse the request, click **Decline**. Claude continues once the server responds.

If no card appears at claude.ai/code or in the **Code** tab, you can't answer the request there. To end the turn in your own session, click the stop button.

### Elicitation modes Claude Code declares

If you build an MCP server, the client capabilities Claude Code sends when it connects tell your server which elicitation modes it can request. Claude Code declares `elicitation: {form: {}, url: {}}` on the following connections, so a server on any of them can request both modes:

* Connections that use [protocol revision 2026-07-28](#mcp-client-runtimes)
* Connections on the earlier protocol revisions, 2025-11-25 and older, to the stdio, `sse`, `http`, and `ws` servers in a user's Claude Code MCP configuration. Requires Claude Code v2.1.287 or later

On its other connections on the earlier revisions, such as to [claude.ai connectors](#use-mcp-servers-from-claude-ai), Claude Code declares the bare `elicitation: {}`, which permits elicitation requests in form mode only.
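A server can read these declarations to decide which modes to request. This is a minimal sketch that assumes the client capabilities are already parsed into a dictionary; the helper name is hypothetical.

```python theme={null}
def elicitation_modes(capabilities):
    """Return the modes the client permits (hypothetical helper)."""
    declared = capabilities.get("elicitation")
    if declared is None:
        # Assumption: no declaration means the client doesn't support elicitation
        return set()
    if not declared:
        # The bare `elicitation: {}` permits form mode only
        return {"form"}
    return {mode for mode in ("form", "url") if mode in declared}


print(sorted(elicitation_modes({"elicitation": {"form": {}, "url": {}}})))
# prints ['form', 'url']
```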

A server built on Java MCP SDK 0.17.0 or earlier can refuse a declaration that has `form` and `url` in it. See [MCP server rejected the elicitation capability](/docs/en/errors#mcp-server-rejected-the-elicitation-capability).

## Use MCP resources

MCP servers can expose resources that you can reference using @ mentions, similar to how you reference files. With `claude -p`, a resource mention stays plain text.

### Reference MCP resources

**1. List available resources**

Type `@` in your prompt to see available resources from all connected MCP servers. Resources appear alongside files in the autocomplete menu.

**2. Reference a specific resource**

Use the format `@server:protocol://resource/path` to reference a resource:

```text wrap theme={null}
Can you analyze @github:issue://123 and suggest a fix?
```

```text wrap theme={null}
Please review the API documentation at @docs:file://api/authentication
```

**3. Reference multiple resources**

You can reference multiple resources in a single prompt:

```text wrap theme={null}
Compare @postgres:schema://users with @docs:file://database/user-model
```

> [!TIP]
>
> * Resources are automatically fetched and included as attachments when referenced
> * Resource paths are fuzzy-searchable in the @ mention autocomplete
> * Claude Code automatically provides tools to list and read MCP resources when servers support them
> * Resources can contain any type of content the MCP server provides, such as text, JSON, or other structured data

MCP Apps UI resources are entries with a `ui://` URI or the `text/html;profile=mcp-app` media type: pages for a host application to render rather than content for Claude to read. They don't appear in the `@` suggestions or in the resource list tool's results, and a server that offers only UI resources shows an empty resource list. Reading a UI resource by its URI still works.
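The filtering rule can be sketched as a predicate over resource entries. The `uri` and `mimeType` field names are assumed from the MCP resource format, and the helper and sample entries are hypothetical.

```python theme={null}
def is_ui_resource(resource):
    """True when either the URI scheme or the media type marks a UI page."""
    # Assumption: entries use the `uri` and `mimeType` fields
    return (
        resource.get("uri", "").startswith("ui://")
        or resource.get("mimeType") == "text/html;profile=mcp-app"
    )


# Hypothetical resource list
resources = [
    {"uri": "ui://dashboard"},
    {"uri": "file://api/authentication", "mimeType": "text/markdown"},
]
listed = [item["uri"] for item in resources if not is_ui_resource(item)]
print(listed)  # prints ['file://api/authentication']
```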

## Use skills from MCP servers

With Skills over MCP, a server can provide [skills](/docs/en/skills) alongside its tools. This works for [claude.ai connectors](#use-mcp-servers-from-claude-ai), [servers you add](#installing-mcp-servers), and [servers from plugins](#plugin-provided-mcp-servers). To [serve skills from a server you build](https://claude.com/docs/connectors/building/skills), implement the [Skills extension](https://modelcontextprotocol.io/extensions/skills/overview), an extension to MCP that defines how servers list and deliver skills.

> [!NOTE]
>
> MCP skills require Claude Code v2.1.331 or later. Skills from claude.ai connectors require v2.1.347 or later. In the Desktop app, check the [Code tab's Claude Code version](/docs/en/desktop#claude-code-version-in-the-code-tab). See [where MCP skills are supported](#requirements-for-skills-from-mcp-servers).

On January 21, 2027, MCP skills turn on by default for Team and Enterprise plans. See [who the change affects and how to keep MCP skills off](#mcp-skills-default-change).

### Find and call MCP skills by name

To find a skill, type `/` at the prompt in the terminal, VS Code, or the Desktop app's Code tab. In the terminal or VS Code, you can also run `/skills`. To use a skill, ask Claude, or type its name as a command. A skill's name is `<server>:<skill>`.

For example, if you added a server named `docs` that has a `pdf` skill, the skill's name is `docs:pdf`, and this command runs it on `report.pdf`:

```text theme={null}
/docs:pdf report.pdf
```

Connector and plugin servers add a prefix, such as `claude_ai_Docs:pdf` in the terminal for a connector named Docs, or `plugin_my-plugin_docs:pdf` for a `docs` server from `my-plugin`. In `<server>`, spaces and punctuation other than `-` become `_`.
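The naming rule can be sketched as follows. The `skill_name` helper and the "Team Wiki" connector are hypothetical, and the sketch assumes ASCII server names with one `_` per replaced character.

```python theme={null}
import re


def skill_name(server, skill, prefix=""):
    """Approximate the <server>:<skill> name (hypothetical helper)."""
    # Assumption: ASCII names, and each replaced character becomes one "_"
    normalized = re.sub(r"[^A-Za-z0-9-]", "_", prefix + server)
    return f"{normalized}:{skill}"


print(skill_name("docs", "pdf"))  # prints docs:pdf
print(skill_name("Team Wiki", "pdf", prefix="claude_ai_"))
# prints claude_ai_Team_Wiki:pdf
```

When in doubt, type `/` at the prompt to see the name Claude Code actually uses.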

### Approvals for MCP skills

When Claude tries to load an MCP skill in [auto mode](/docs/en/permission-modes#eliminate-prompts-with-auto-mode), the classifier replaces [most prompts](/docs/en/permission-modes#when-auto-mode-falls-back) and decides without reading the skill. In Manual or `acceptEdits` mode, you see a prompt. In the terminal, select **Allow this version**, if shown, to skip the prompt and the classifier until the skill's files change. To remove the approval, delete its rule in `/permissions`.

With an [ask rule](#block-a-servers-skills-or-ask-first) or the [**Restrict to Always ask**](#restrict-mcp-skills-for-organizations) option, Claude needs your approval each time it loads a skill, including in auto, plan, and `bypassPermissions` modes. In plan mode with neither of those set, you still see the prompt, even for versions you allowed. The exception is terminal sessions with [bypass available](/docs/en/permission-modes#skip-all-checks-with-bypasspermissions-mode), where the skill can load without a prompt.

> [!NOTE]
>
> When you type a skill's command at the prompt or send it over Remote Control, the skill can load without approval.

#### Set rules for a server's skills

Add a [permission rule](/docs/en/permissions) to block an MCP server's skills, see a prompt each time Claude loads one, or skip the prompt. In the terminal, run `/permissions` to add one.

These example rules use `docs` as the [server name](#run-an-mcp-skill):

| To | Add to | Rule |
| :- | :- | :- |
| Block its skills, including typed commands | `deny` | `Skill(mcp__docs__*)` |
| Block only its `pdf` skill | `deny` | `Skill(docs:pdf)` |
| Block its skills and tools | `deny` | `mcp__docs` |
| See a prompt each time Claude loads one | `ask` | `Skill(mcp__docs__*)` |
| Approve all versions of its skills | `allow` | `Skill(mcp__docs__*)` |

Add the `allow` rule to user or managed settings. It works for servers you added at user or local scope and for managed servers, but not for connectors, `.mcp.json` servers, or plugin servers. `Skill(mcp__docs__*)` rules require Claude Code v2.1.331 or later.
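You can combine rules from the table. As a sketch, this script prints settings JSON that blocks the `pdf` skill and prompts for the server's other skills. It assumes rules go in `deny` and `ask` lists under a `permissions` key and that a `deny` rule takes precedence over an `ask` rule; check the permissions page to confirm both.

```python theme={null}
import json

# Assumption: rules live in lists under a top-level `permissions` key
settings = {
    "permissions": {
        # Block one skill from the `docs` server
        "deny": ["Skill(docs:pdf)"],
        # Prompt each time Claude loads a skill from that server
        "ask": ["Skill(mcp__docs__*)"],
    }
}

print(json.dumps(settings, indent=2))
```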

With `deny` rules, normal [resource reads](#use-mcp-resources) from the server are still allowed. To block those on every server, along with the supporting files of skills you allow, deny `ReadMcpResourceTool`.

### Security scanning for MCP skills

Anthropic scans skills from some connectors, with [exceptions and limitations](#limitations-of-mcp-skills). In some organizations, including those with [zero data retention](/docs/en/zero-data-retention) or [customer-managed encryption keys](https://platform.claude.com/docs/en/manage-claude/cmek), connector skills load without a scan after an Owner turns on the [**Skills over MCP** setting](#turn-on-skills-for-an-organization). Otherwise, for the following connectors, a skill version can load only after its scan finishes, and a version that fails the scan is blocked:

* Third-party [Directory](https://claude.ai/directory) connectors you add on claude.ai
* Custom connectors, while your Enterprise organization keeps security scanning turned on in the [**Policy** tab or page of **Organization settings**](https://claude.ai/admin-settings/skills?tab=policy). The setting is named **Plugin security scanning** or **Skill and plugin security scanning**.

Anthropic doesn't scan skills from other connectors or servers, including Directory servers added with `claude mcp add`.

> [!WARNING]
>
> Skills can direct Claude to run code. Servers can change skills at any time. Add only servers you trust.

### MCP skill availability

When you sign in with `/login` on a Pro, Max, or Ultra plan, MCP skills are on. With `/login` on a Team or Enterprise plan, they're off until your organization [turns them on](#turn-on-skills-for-an-organization). On January 21, 2027, MCP skills [turn on by default for Team and Enterprise plans](#mcp-skills-default-change). On a cloud provider such as Amazon Bedrock, MCP skills are off until your administrator [turns them on](#mcp-skills-on-cloud-providers).

With an API key or a Console login, MCP skills are on. They're also on with a [long-lived token](/docs/en/authentication#generate-a-long-lived-token) from a Pro, Max, Ultra, Team, or Enterprise plan. For these sign-ins, claude.ai connectors don't load, so you can use skills only from other MCP servers.

#### Where MCP skills are supported

You can use MCP skills in the VS Code extension, in local sessions you start in the Desktop app, and in a terminal, including in JetBrains IDEs. You can also use them in [cloud sessions](/docs/en/claude-code-on-the-web) you start at claude.ai/code or in the Desktop or mobile app.

You also need a Fable model, or Claude Opus 4.8, Sonnet 5, Haiku 5.5, or later. Unless you use a [cloud provider](#mcp-skills-on-cloud-providers), you need a direct connection to Anthropic with [feature flag fetching](/docs/en/env-vars#features-that-need-feature-flag-fetching) on. MCP skills aren't supported in any of the following setups:

* **Sessions**: `claude -p`, [GitHub Actions](/docs/en/github-actions), and the Agent SDK
* **[`claude remote-control` server mode](/docs/en/remote-control#start-a-remote-control-session)**: Team and Enterprise plans, Claude Code before v2.1.349, and sessions you didn't start at claude.ai/code or in the Desktop or mobile app
* **Cloud sessions**: those started with `claude --cloud` or from Slack, [scheduled tasks](/docs/en/routines), [claude.ai project](/docs/en/claude-projects) threads, and [self-hosted environments](/docs/en/self-hosted-environments)
* **Servers in the Desktop app**: claude.ai connectors in [SSH](/docs/en/desktop-ssh) and [WSL](/docs/en/desktop-wsl) sessions, Desktop extensions, and servers from [`claude_desktop_config.json`](/docs/en/desktop#mcp-servers-from-the-claude-desktop-chat-app)
* **Connections**: a custom `ANTHROPIC_BASE_URL`, `apiKeyHelper`, or `ANTHROPIC_AUTH_TOKEN`. On a cloud provider, see the [endpoint requirement](#mcp-skills-on-cloud-providers) instead.
* **Compliance settings**: organizations with [HIPAA](/docs/en/hipaa-setup) enabled, and cloud sessions in organizations with [zero data retention](/docs/en/zero-data-retention). In some other organizations, including those with [customer-managed encryption keys](https://platform.claude.com/docs/en/manage-claude/cmek), connector skills aren't supported in Desktop app or cloud sessions. On a cloud provider, [your administrator decides](#mcp-skills-on-cloud-providers) instead.
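
The **Connections** case is one you can partly check from a terminal. This minimal sketch prints whichever of the two listed environment variables is set in your shell. The `skill_blocking_vars` name is hypothetical, and the sketch doesn't check whether an `ANTHROPIC_BASE_URL` value is custom:

```bash theme={null}
# Hypothetical helper: print each listed connection variable that is set.
skill_blocking_vars() {
  for name in ANTHROPIC_BASE_URL ANTHROPIC_AUTH_TOKEN; do
    if [ -n "$(printenv "$name")" ]; then
      echo "$name"
    fi
  done
}

skill_blocking_vars
```

Empty output doesn't rule out this case. `apiKeyHelper` is a settings key, and a settings file can also define these variables in its `env` field.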

With an API key, a Console login, or a long-lived token, MCP skills are off if your organization uses zero data retention or customer-managed encryption keys, or has product feedback turned off.

To use an interactive terminal session's MCP skills from your phone or browser, connect to the session over [Remote Control](/docs/en/remote-control), then ask Claude to use a skill. In Claude Code v2.1.332 or later, you can also send the skill's command.

### MCP skill limitations

Each server shows up to 100 skills. [Scanned skills](#safety-of-mcp-skills) also have these limits:

* **Size**: 16 MiB and 512 files per skill
* **Files the scan can skip**: PNG, JPEG, GIF, BMP, ICO, SVG, PDF, WOFF, WOFF2, TTF, EOT, MP3, MP4, WAV, AVI, MOV, and common dependency lock files
* **Unsupported files**: skills with a `.zip` archive or a system file such as `.DS_Store` don't load. A skill can fail the scan if it has compiled code, minified code, or an archive the scan can't open.
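
If you author skills, you can check a skill directory against the size, file count, and file type limits before you serve it. This is a rough local check, not the scan itself. The `check_skill_limits` name and the sample directory are hypothetical, and the sketch assumes the size limit applies to the sum of the file sizes:

```bash theme={null}
# Hypothetical helper: print one line per limit that a skill directory breaks.
check_skill_limits() {
  files=$(( $(find "$1" -type f | wc -l) ))
  # Assumption: the 16 MiB limit applies to the total bytes across all files.
  bytes=$(( $(find "$1" -type f -exec cat {} + | wc -c) ))

  if [ "$files" -gt 512 ]; then
    echo "too many files: $files"
  fi
  if [ "$bytes" -gt $((16 * 1024 * 1024)) ]; then
    echo "too large: $bytes bytes"
  fi
  # Only the two file types named above; other system files aren't checked.
  find "$1" -type f \( -name '*.zip' -o -name '.DS_Store' \) | sed 's/^/unsupported: /'
}

# Sample skill directory that contains a stray system file
skill_dir=$(mktemp -d)
echo "sample" > "$skill_dir/SKILL.md"
touch "$skill_dir/.DS_Store"
check_skill_limits "$skill_dir"
```

The check can't predict scan failures from compiled or minified code.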

### Turn on MCP skills for organizations

To turn on MCP skills for Team or Enterprise members who sign in with `/login`:

* **Connectors**: an [Owner](/docs/en/server-managed-settings#access-control) turns on the **Skills over MCP** setting in [**Organization settings > Connectors**](https://claude.ai/admin-settings/connectors). Your organization's [**Plugins and skills** setting](https://claude.ai/admin-settings/skills?tab=policy) must also be on.
* **Other servers, including plugin servers**: set [`disableDirectMcpSkills`](/docs/en/settings-reference#disabledirectmcpskills) to `false` in [managed settings](/docs/en/managed-settings), in the highest-ranked [admin source](/docs/en/managed-settings#how-claude-code-combines-managed-sources) you use. For cloud sessions, set it in server-managed settings, after you check [how they affect your device settings](/docs/en/server-managed-settings#settings-precedence)
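
For servers other than connectors, the change is a single key. This minimal sketch writes it to a temporary draft file, assuming the key sits at the top level of the settings object. Add the key to the admin source you already use rather than replacing that source's contents:

```bash theme={null}
# Draft only: a temporary file, not a real managed settings location.
# Assumption: the key sits at the top level of the settings object.
draft=$(mktemp)
cat > "$draft" <<'EOF'
{
  "disableDirectMcpSkills": false
}
EOF
cat "$draft"
```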

If your Enterprise organization uses [custom roles](https://support.claude.com/en/articles/13930452), also turn on the **Skills over MCP** permission in [**Organization settings > Roles**](https://claude.ai/admin-settings/roles) for each role whose members need skills from connectors.

> [!WARNING]
>
> Turn skills on only if you trust your members' servers: skill instructions or code can make Claude take unintended actions, including through [prompt injection](/docs/en/security#protect-against-prompt-injection).

#### Keep MCP skills off when the Team and Enterprise default changes

On January 21, 2027, MCP skills turn on by default for Team and Enterprise members who sign in with `/login`. The default stays off for organizations with a compliance setting such as [HIPAA](/docs/en/hipaa-setup), [zero data retention](/docs/en/zero-data-retention), or [customer-managed encryption keys](https://platform.claude.com/docs/en/manage-claude/cmek).

To keep MCP skills off, change both of these settings before January 21, 2027:

* **Connectors**: an [Owner](/docs/en/server-managed-settings#access-control) selects **Keep disabled** for **Skills over MCP** in [**Organization settings > Connectors**](https://claude.ai/admin-settings/connectors). If the Owner doesn't see the **Keep disabled** button, connector skills don't change on January 21.
* **Other servers, including plugin servers**: set [`disableDirectMcpSkills`](/docs/en/settings-reference#disabledirectmcpskills) to `true` in a [managed settings](/docs/en/managed-settings) source you already use. With a managed settings file or MDM policy, you also turn off these servers' skills for [other sign-ins](#restrict-mcp-skills-for-organizations), such as API keys. If you leave `disableDirectMcpSkills` unset, skills from these servers turn on in terminal, VS Code, and local Desktop app sessions that run Claude Code v2.1.347 or later.
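
Because an unset key follows the new default, it helps to confirm what a managed settings file currently says. This sketch reports `true`, `false`, or `unset`. The `skills_setting` name and sample file are hypothetical, and the text match assumes the key appears at most once with its value on the same line:

```bash theme={null}
# Hypothetical helper: print the key's value in a settings file, or "unset".
# Assumption: the key appears at most once, on the same line as its value.
skills_setting() {
  value=$(sed -n 's/.*"disableDirectMcpSkills"[[:space:]]*:[[:space:]]*\([a-z]*\).*/\1/p' "$1")
  echo "${value:-unset}"
}

# Sample file that keeps these servers' skills off
sample=$(mktemp)
printf '{\n  "disableDirectMcpSkills": true\n}\n' > "$sample"
skills_setting "$sample"   # true
```

The helper reads one file, so it doesn't account for other admin sources. If any admin source sets `true`, the skills stay off.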

If you turn on the [**Plugins and skills** setting](https://claude.ai/admin-settings/skills?tab=policy) after January 21, the **Skills over MCP** setting can turn on too, so confirm that it's still off.

#### Turn on MCP skills on cloud providers

To turn on MCP skills on a cloud provider, set [`disableDirectMcpSkills`](/docs/en/settings-reference#disabledirectmcpskills) to `false` in [managed settings](/docs/en/managed-settings), in the highest-ranked [admin source](/docs/en/managed-settings#how-claude-code-combines-managed-sources) that [reaches cloud provider sessions](/docs/en/server-managed-settings#platform-availability). If that source already sets `disableDirectMcpSkills` to `false` for Team or Enterprise members, MCP skills turn on for cloud provider sessions too.

These cloud providers support MCP skills: Amazon Bedrock, Claude Platform on AWS, Google Cloud's Agent Platform, Claude Models on Google Cloud (Anthropic managed), and Microsoft Foundry. Your developers need Claude Code v2.1.347 or later and a [supported model and session type](#where-mcp-skills-are-supported).

Before you set `disableDirectMcpSkills` to `false`, check your MCP servers, endpoints, and compliance requirements:

* **MCP servers**: turn skills on only if you trust the servers that your developers add. Anthropic [doesn't scan these skills](#safety-of-mcp-skills).
* **Endpoints**: connect Claude Code to your cloud provider's endpoint. MCP skills stay off when Claude Code connects through a [Claude apps gateway](/docs/en/claude-apps-gateway), or when `ANTHROPIC_BEDROCK_BASE_URL` or a similar variable points at a proxy or [LLM gateway](/docs/en/llm-gateway).
* **Compliance**: decide whether your HIPAA or zero data retention requirements allow MCP skills. On a cloud provider, Claude Code doesn't check the compliance settings of your Anthropic organization.
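
For the endpoint check, one starting point is to list the base URL overrides in a developer's environment and confirm that none points at a proxy or gateway. The `base_url_overrides` name is hypothetical, and the sketch assumes the relevant variables start with `ANTHROPIC_` and end with `BASE_URL`:

```bash theme={null}
# Hypothetical helper: print NAME=value for each base URL override in the environment.
# Assumption: the relevant variables match ANTHROPIC_*BASE_URL.
base_url_overrides() {
  env | sed -n '/^ANTHROPIC_[A-Z_]*BASE_URL=/p'
}

base_url_overrides
```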

#### Restrict MCP skills for organizations

To restrict one connector's skills, open the connector in [**Organization settings > Connectors**](https://claude.ai/admin-settings/connectors). Turn off the **Skills from this connector** switch to block its skills, including [typed commands](#run-an-mcp-skill), and keep its tools available.

To restrict the connector's skills and unconfigured tools together, change **Default restriction for unconfigured tools**:

* **Restrict to Always ask**: Claude needs approval each time it loads a skill
* **Restrict to Blocked**: no skill loads, including typed commands

[Per-tool controls](#organization-controls-on-connector-tools) don't apply to skills.

On devices you manage, developers can also sign in with a personal plan, an API key, or a long-lived token, where your organization's defaults don't apply. To turn skills off on those devices, set these keys to `true` in a [managed settings file or MDM policy](/docs/en/managed-settings#choose-a-delivery-mechanism):

* **`disableDirectMcpSkills`**: turns off skills from servers other than connectors
* **[`disableClaudeAiConnectors`](#disable-claude-ai-connectors)**: turns off the connectors Claude Code fetches, including their skills and tools
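
Setting both keys covers connectors and other servers. This minimal sketch writes them to a temporary draft file, assuming both keys sit at the top level of the settings object:

```bash theme={null}
# Draft only: a temporary file, not a real managed settings location.
# Assumption: both keys sit at the top level of the settings object.
draft=$(mktemp)
cat > "$draft" <<'EOF'
{
  "disableDirectMcpSkills": true,
  "disableClaudeAiConnectors": true
}
EOF
cat "$draft"
```

Leave out `disableClaudeAiConnectors` if developers still need connector tools, since it turns those off as well.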

Normal [resource reads](#use-mcp-resources) from MCP servers are still allowed when skills are turned off.

### Choose between plugin skills and MCP skills

If you publish both a [plugin](/docs/en/plugins/overview) and an MCP server, put a skill in the plugin when the skill is the same for every user. Serve a skill from the server when the skill's content depends on the user's account with your service, such as the account's organization, role, or settings. To get a plugin skill, users who connect to your server need the plugin too.

Put each skill in the plugin or the server, not both, because a skill in both can appear twice. For example, if `my-plugin` and a server that users add as `docs` both have a `pdf` skill, users and Claude can see `my-plugin:pdf` and `docs:pdf`.
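
One way to catch overlap before a release is to compare the two lists of skill names. In this sketch, every name other than `pdf` is a hypothetical placeholder, and the lists are assumed to hold one name per line:

```bash theme={null}
# Hypothetical skill names, one per line; comm needs sorted input.
plugin_skills=$(mktemp)
server_skills=$(mktemp)
printf '%s\n' pdf release-notes | sort > "$plugin_skills"
printf '%s\n' pdf account-report | sort > "$server_skills"

# Print only the names that appear in both lists
comm -12 "$plugin_skills" "$server_skills"   # pdf
```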

Before you serve an MCP skill, check its requirements and limits, for example:

* **Files**: have the server list every file in the skill with its SHA-256 digest, as the [Skills extension](https://modelcontextprotocol.io/extensions/skills/overview) describes
* **Features**: you can use the [`allowed-tools` field](/docs/en/skills#pre-approve-tools-for-a-skill) and [`!` commands](/docs/en/skills#inject-dynamic-context) in a [plugin skill](/docs/en/plugins/components#skills), but not in an MCP skill. For other unsupported features, see [Skills from MCP servers](/docs/en/skills#skills-from-mcp-servers).
* **Availability**: check [which users can use MCP skills](#requirements-for-skills-from-mcp-servers) and [why a server's skills might not load](#troubleshoot-mcp-skills)
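
For the **Files** requirement, you need a digest for each file in the skill. This sketch computes them with `sha256sum`, which it assumes is installed (`shasum -a 256` is the usual alternative on macOS). The `list_skill_digests` name and sample directory are hypothetical, and the output is plain `sha256sum` text, not the format the Skills extension defines:

```bash theme={null}
# Hypothetical helper: print "<digest>  <relative path>" for each file in a skill.
# Assumption: file names contain no newlines.
list_skill_digests() {
  (
    cd "$1" || exit 1
    find . -type f | sort | while IFS= read -r file; do
      sha256sum "$file"
    done
  )
}

# Sample skill directory with one file
skill_dir=$(mktemp -d)
printf 'hello\n' > "$skill_dir/SKILL.md"
list_skill_digests "$skill_dir"
```

Recompute the digests whenever a file changes, since any edit changes that file's digest.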

### Troubleshoot MCP skills

If skills from MCP servers are missing, check the [supported setups](#requirements-for-skills-from-mcp-servers), [approval](#approvals-for-mcp-skills), the [`claude --debug=mcp` log](/docs/en/debug-your-config#check-mcp-servers), and these cases:

| What you see | What to do |
| :- | :- |
| A **Features** row in `/status` that names a variable, such as `DISABLE_TELEMETRY` | Unset the variable to turn [feature flag fetching](/docs/en/env-vars#features-that-need-feature-flag-fetching) on, then restart Claude Code |
| `Unknown command`, or Claude treats the command as text | Send the command again |
| `Claude Code could not read whether your organization limits this connector` in a prompt | Restart Claude Code |
| `scan of this skill has no result yet` | Retry in a minute, and again after 15 minutes. If you still see the message, ask the connector's provider to check for causes such as an [unsupported `.zip` archive](#limitations-of-mcp-skills). |
| `scan stopped this version` | Tell the connector's provider |
| On a version before v2.1.347, a claude.ai connector shows tools but no skills | Update to Claude Code v2.1.347 or later from the latest [release channel](/docs/en/setup#configure-release-channel) |
| A connector or server shows tools but no skills | Ask its provider whether it serves skills to Claude Code. Anthropic keeps skills off for some connectors. |
| No **Protocol** row on a connected server's `/mcp` page | Confirm the server supports [MCP revision](#mcp-client-runtimes) 2026-07-28 or later, over HTTP or stdio. If a stdio server takes over 3 seconds to start, change its command from `npx` to the installed program, then select **Reconnect**. |
| On v2.1.331, a **Protocol** row but no **View skills** option on a connected server's `/mcp` page | Update to Claude Code v2.1.332 or later. Some servers don't list skills to earlier versions. |
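
Two of these cases depend on your Claude Code version. This sketch compares a version number against both thresholds, assuming your `sort` supports `-V`. The `version_at_least` name is hypothetical, and `installed` is a sample value to replace with the number that `claude --version` reports:

```bash theme={null}
# Hypothetical helper: succeed when version $1 is the same as or later than version $2.
# Assumption: sort supports -V (version ordering).
version_at_least() {
  [ "$(printf '%s\n%s\n' "$1" "$2" | sort -V | head -n 1)" = "$2" ]
}

installed="2.1.331"   # sample value
for required in 2.1.332 2.1.347; do
  if version_at_least "$installed" "$required"; then
    echo "$installed meets $required"
  else
    echo "$installed is older than $required"
  fi
done
```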

## Scale with MCP tool search

Tool search keeps MCP context usage low by deferring tool definitions until Claude needs them. Only tool names and server instructions load at session start, so adding more MCP servers has minimal impact on your context window. Claude Code doesn't impose a fixed per-server tool cap; the practical limit is your context window budget.

> [!NOTE]
>
> Tool search isn't supported on Microsoft Foundry [deployments hosted on Azure](https://platform.claude.com/docs/en/build-with-claude/claude-in-microsoft-foundry#hosting-options), which reject it server-side: Claude Code detects the rejection and loads MCP tools upfront for that deployment instead. [`ENABLE_TOOL_SEARCH`](#configure-tool-search) can't override this, since the rejection comes from the deployment itself.

### Tool search for MCP server authors

If you're building an MCP server, the server instructions field matters more with tool search enabled, because instructions load at session start while tool definitions are deferred. Server instructions help Claude understand when to search for your tools, similar to how [skills](/docs/en/skills) work.

Add clear, descriptive server instructions that explain:

* What category of tasks your tools handle
* When Claude should search for your tools
* Key capabilities your server provides
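
As a sketch, instructions for a hypothetical ticket tracker server could cover the three points in one line each. The wording and capabilities are assumptions for illustration, and how you pass the string to clients depends on your server framework:

```bash theme={null}
# Hypothetical instructions: task category, when to search, key capabilities.
instructions=$(cat <<'EOF'
Ticket tracker tools for bug reports and feature requests.
Search these tools when the user mentions a ticket, an issue key, or a sprint.
The tools can search tickets by keyword, read ticket history, and add comments.
EOF
)
echo "$instructions"
```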

Claude Code truncates tool descriptions and server instructions that exceed these default limits, and Claude sees only the text before the cut:

* **Server instructions, and the description of a tool that loads upfront**: 4,096 characters
* **The description of a tool that Claude loads through tool search**: 16,384 characters

Keep descriptions and instructions concise, and put critical details near the start. When tool search matches Claude's query against a tool's description, it reads only the part within the shorter limit, so put the words Claude would search for near the start too.

A tool loads upfront and keeps the shorter limit whenever it isn't deferred, for example when [tool search is off](#configure-tool-search), when the tool is [marked to load upfront](#per-tool-alwaysload), or when its server is [exempt from deferral](#exempt-a-server-from-deferral).

Before v2.1.296, the shorter limit was 2,048 characters, and before v2.1.295 it applied to every tool description, including one loaded through tool search.
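
To see which of the current default limits a tool description runs into, you can compare its length against both. The `description_status` name is hypothetical, and the sketch assumes your shell counts characters the same way Claude Code does, which may not hold for non-ASCII text:

```bash theme={null}
# Hypothetical helper: classify a tool description against the two default limits.
# Assumption: the shell's character count matches Claude Code's.
description_status() {
  length=${#1}
  if [ "$length" -gt 16384 ]; then
    echo "cut however the tool loads"
  elif [ "$length" -gt 4096 ]; then
    echo "cut when the tool loads upfront"
  else
    echo "fits"
  fi
}

description_status "Searches the ticket tracker by keyword"   # fits

# A 5,000-character string falls between the two limits
long=$(head -c 5000 /dev/zero | tr '\000' 'x')
description_status "$long"   # cut when the tool loads upfront
```

Because users can turn off deferral for your server, staying within 4,096 characters is the safer target.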

#### Change the description length limits

To change the [default limits](#for-mcp-server-authors) of 4,096 and 16,384 characters for the MCP servers in your session, set [`CLAUDE_CODE_MAX_MCP_DESCRIPTION_LENGTH`](/docs/en/env-vars#variables) to a number of characters. Claude Code uses that number for both limits. With `8192`, for example, you raise the 4,096-character limit on server instructions and tool descriptions loaded upfront, and lower the 16,384-character limit on tool descriptions loaded through tool search. This variable requires Claude Code v2.1.280 or later.
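
A minimal sketch of the `8192` example, assuming you start `claude` from the same shell afterward so it inherits the variable:

```bash theme={null}
# One value replaces both defaults: 4,096 rises to 8,192 and 16,384 drops to 8,192.
# Assumption: you start claude from this shell, so it inherits the variable.
export CLAUDE_CODE_MAX_MCP_DESCRIPTION_LENGTH=8192
```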

Descriptions and instructions from some of the MCP servers that Anthropic hosts at `api.anthropic.com` reach Claude in full, and setting this variable doesn't cut them.

#### Mark a tool to load upfront or stay deferred

To control how one of your server's tools loads, set `"anthropic/alwaysLoad"` in that tool's `_meta` object. The person who adds your server to Claude Code can also set [`alwaysLoad`](#exempt-a-server-from-deferral) for the whole server in their configuration, and their setting can override yours:

| Your tool's value | What happens |
| :- | :- |
| `true` | The tool loads upfront. Startup doesn't wait for your server because of this value. The person configuring your server can still [defer all of its tools](#defer-a-servers-tools) |
| `false` | The tool stays deferred when their configuration sets `"alwaysLoad": true`. This applies when your server is passed with [`--mcp-config`](/docs/en/cli-reference#cli-flags), supplied by an [Agent SDK application](/docs/en/agent-sdk/mcp#in-code), or provided by a [plugin](#plugin-provided-mcp-servers). On other servers the tool loads upfront. Requires Claude Code v2.1.285 or later |

The following `tools/list` entry asks for one tool to load upfront:

```json theme={null}
{
  "name": "search_tickets",
  "description": "Searches the ticket tracker by keyword",
  "_meta": {
    "anthropic/alwaysLoad": true
  }
}
```
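
The tool's value and the server's value combine into one outcome. This sketch models the rules on this page, not Claude Code's implementation. The `tool_loading` name and the origin labels are hypothetical, and the sketch assumes tool search is on, `ENABLE_TOOL_SEARCH` is unset, and Claude Code is v2.1.287 or later:

```bash theme={null}
# Hypothetical model. Arguments: server alwaysLoad, tool alwaysLoad, server origin.
# Each alwaysLoad value is true, false, or unset.
# Assumption: tool search is on and Claude Code is v2.1.287 or later.
tool_loading() {
  server="$1"
  tool="$2"
  origin="$3"

  if [ "$server" = false ]; then
    echo deferred   # the server setting defers every tool
  elif [ "$server" = true ]; then
    if [ "$tool" = false ]; then
      # The tool's false value applies only for these origins
      case "$origin" in
        mcp-config|agent-sdk|plugin) echo deferred; return ;;
      esac
    fi
    echo upfront
  elif [ "$tool" = true ]; then
    echo upfront    # no server setting, so the tool's value decides
  else
    echo deferred   # the default
  fi
}

tool_loading unset true other    # upfront
tool_loading false true other    # deferred
tool_loading true false plugin   # deferred
tool_loading true false other    # upfront
```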

### Configure tool search

Tool search is enabled by default: MCP tools are deferred and discovered on demand.

Outside the [desktop app](/docs/en/desktop)'s Code tab, setting [`CLAUDE_CODE_DISABLE_EXPERIMENTAL_BETAS`](/docs/en/env-vars) keeps tool search off. You can't override it by setting `ENABLE_TOOL_SEARCH` yourself. On Claude Code v2.1.227 or later, your organization can use [managed settings](/docs/en/managed-settings) to keep tool search on even when this variable is set, depending on how you sign in and connect. [Disable pre-release capabilities](/docs/en/llm-gateway-protocol#disable-pre-release-capabilities) covers where the override applies and what the variable strips.

> [!NOTE]
>
> The `CLAUDE_CODE_DISABLE_EXPERIMENTAL_BETAS` variable has an exception in the [desktop app](/docs/en/desktop)'s Code tab. If you set it yourself and sign in to the app with a Claude account, tool search can stay on. To turn tool search off there, also [set](/docs/en/desktop#set-environment-variables-for-local-sessions) `ENABLE_TOOL_SEARCH` to `false`.

Claude Code uses tool search on Claude Opus 4, Claude Sonnet 4, Claude Haiku 4.5, and later models. On earlier models, Claude Code loads all MCP tools upfront, and `ENABLE_TOOL_SEARCH=true` doesn't override this.

On Google Cloud's Agent Platform, the cutoff is a later model generation:

* **Claude Opus 4.5, Sonnet 4.5, Haiku 4.5, and later**: tool search is on by default, the same as on the Anthropic API.
* **Earlier Agent Platform models**: Claude Code loads all MCP tools upfront, because their serving stacks reject the required beta header. `ENABLE_TOOL_SEARCH=true` doesn't override this.

Control tool search behavior with the `ENABLE_TOOL_SEARCH` environment variable:

| Value | Behavior |
| :- | :- |
| (unset) | All MCP tools deferred and loaded on demand. Loaded upfront on models earlier than Opus 4 and Sonnet 4, on the [earlier Agent Platform models](#configure-tool-search), and on Microsoft Foundry deployments hosted on Azure |
| `true` | MCP tools deferred, with the same fallbacks as (unset) |
| `auto` | Threshold mode. Tools that would otherwise be deferred load upfront while their definitions total under 10% of the context window. At 10% or more, tool search turns on, and those tools can [stay deferred](#tools-that-stay-deferred-below-the-threshold) even if the total falls under 10% |
| `auto:N` | Threshold mode with a custom percentage, where `N` is 0-100. For example, `auto:5` for 5% |
| `false` | All MCP tools loaded upfront, no deferral |

```bash theme={null}
# Use a custom 5% threshold
ENABLE_TOOL_SEARCH=auto:5 claude

# Disable tool search entirely
ENABLE_TOOL_SEARCH=false claude
```

Alternatively, set the value in your [settings.json `env` field](/docs/en/settings-reference#env).
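
This minimal sketch writes the 5% threshold in that form to a temporary draft file. It assumes you merge the `env` entry into your existing settings rather than replacing the file:

```bash theme={null}
# Draft only: a temporary file, not your real settings.json.
# Assumption: you merge this entry into any env object you already have.
draft=$(mktemp)
cat > "$draft" <<'EOF'
{
  "env": {
    "ENABLE_TOOL_SEARCH": "auto:5"
  }
}
EOF
cat "$draft"
```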

You can also disable the `ToolSearch` tool specifically:

```json theme={null}
{
  "permissions": {
    "deny": ["ToolSearch"]
  }
}
```

If you deny `ToolSearch` or leave it out of [`--tools`](/docs/en/cli-reference#cli-flags), MCP tools load upfront instead, but a request can still carry a placeholder `defer_loading` entry. If a gateway rejects that entry, see [Tool search through an LLM gateway](#tool-search-through-a-gateway).

#### Tool search through an LLM gateway

> [!NOTE]
>
> These cases are covered elsewhere:
>
> * **You've set `CLAUDE_CODE_DISABLE_EXPERIMENTAL_BETAS`**: see [how it affects tool search](#configure-tool-search)
> * **A request failed with an error that names `defer_loading` or `tool_reference`**: see [Extra inputs are not permitted](/docs/en/errors#extra-inputs-are-not-permitted)

When `ANTHROPIC_BASE_URL` points to a gateway, Claude Code expects the gateway to forward `defer_loading` tool fields and `tool_reference` blocks [along with the `anthropic-beta` header](/docs/en/llm-gateway-protocol#beta-header-and-body-field-pairs). Tool search is on by default behind the gateway, so MCP tools are [deferred](#scale-with-mcp-tool-search) and requests include those fields and blocks. Before v2.1.304, tool search was off behind a gateway unless `ENABLE_TOOL_SEARCH` was `true`, `auto`, or `auto:N`.

On v2.1.305 or later, Claude Code can [retry a request without tool search](/docs/en/llm-gateway-protocol#retry-without-tool-search) after a `400` or `422`. When the retry works, nothing shows on screen and you don't need to do anything: MCP tools load upfront instead. Claude Code tries tool search again later, at the cost of another rejected request.

#### Tools that stay deferred below the `ENABLE_TOOL_SEARCH=auto` threshold

If [`/context`](/docs/en/commands#all-commands) labels tools `(deferred)` or `(loaded on-demand)` even though their definitions total less than the `auto` threshold, tool search turned on earlier in the conversation and stayed on. The total can drop after that point, for example while MCP servers reconnect after you resume a session. You don't need to do anything: Claude loads each of those tools when a task needs it.
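
The behavior can be sketched as a threshold check plus a flag for whether tool search is already on. This is a simplified model, not Claude Code's implementation. The `threshold_mode` name and the 200,000-token window are hypothetical, and the sketch assumes both sizes are measured in tokens:

```bash theme={null}
# Hypothetical model. Arguments: definition size, window size, percent, already on (yes/no).
# Assumption: both sizes are in tokens, and tool search stays on once it turns on.
threshold_mode() {
  if [ "$4" = yes ] || [ $(($1 * 100)) -ge $(($2 * $3)) ]; then
    echo deferred
  else
    echo upfront
  fi
}

threshold_mode 15000 200000 10 no    # upfront (7.5% is under 10%)
threshold_mode 20000 200000 10 no    # deferred (exactly 10%)
threshold_mode 15000 200000 10 yes   # deferred (under 10%, but already on)
```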

### Exempt a server from deferral

If a server's tools should always be visible to Claude without a search step, set `alwaysLoad` to `true` in that server's configuration. The server's tools then load into context regardless of the `ENABLE_TOOL_SEARCH` setting. Use this for a small number of tools that Claude needs on every turn, since each upfront tool consumes context that would otherwise be available for your conversation.

The following `.mcp.json` entry exempts one HTTP server while leaving other servers deferred:

```json theme={null}
{
  "mcpServers": {
    "core-tools": {
      "type": "http",
      "url": "https://mcp.example.com/mcp",
      "alwaysLoad": true
    }
  }
}
```

The `alwaysLoad` field is available on all server types.

### Defer a server's tools

To keep all of a server's tools behind tool search, set `"alwaysLoad": false` in that server's entry in your MCP configuration. This also defers tools that the server's author has [marked to load upfront](#per-tool-alwaysload). If you leave `alwaysLoad` out, those marked tools load upfront. This setting requires Claude Code v2.1.287 or later.
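
This minimal sketch writes such an entry, in `.mcp.json` form, to a temporary draft file. The `tickets` server name and its URL are hypothetical placeholders:

```bash theme={null}
# Draft only: a temporary file, not your real .mcp.json.
# The server name and URL are hypothetical placeholders.
draft=$(mktemp)
cat > "$draft" <<'EOF'
{
  "mcpServers": {
    "tickets": {
      "type": "http",
      "url": "https://tickets.example.com/mcp",
      "alwaysLoad": false
    }
  }
}
EOF
cat "$draft"
```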

## Use MCP prompts as commands

MCP servers can expose prompts that become available as commands in Claude Code.

Prompts from a server named `anthropic-skills` don't appear, because Claude Code [reserves that name](/docs/en/skills#names-reserved-for-synced-skills) for skills synced from claude.ai. The server's tools still work. Rename the server in your MCP configuration to list its prompts.

### Execute MCP prompts

Type `/` to see the commands available to you, including those from MCP servers. Claude Code lists each MCP prompt as `/servername:promptname (MCP)`. Typing `/mcp__servername__promptname` also runs it.

To run an MCP prompt without arguments, type its command:

```text wrap theme={null}
/mcp__github__list_prs
```

To pass arguments, put them after the command, separated by spaces:

```text wrap theme={null}
/mcp__github__pr_review 456
```

```text wrap theme={null}
/mcp__jira__create_issue login-bug high
```

When you type the `/mcp__servername__promptname` form, replace any character in the server name other than an ASCII letter, digit, underscore, or hyphen with `_`.
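
The substitution can be sketched as a small function that builds the command from a server name and a prompt name. The `mcp_prompt_command` name and the `docs.internal api` server are hypothetical, and the sketch assumes an ASCII server name:

```bash theme={null}
# Hypothetical helper: build the /mcp__servername__promptname command.
# Assumption: the server name is ASCII; LC_ALL=C replaces other text byte by byte.
mcp_prompt_command() {
  server=$(printf '%s\n' "$1" | LC_ALL=C sed 's/[^A-Za-z0-9_-]/_/g')
  echo "/mcp__${server}__$2"
}

mcp_prompt_command "github" "list_prs"             # /mcp__github__list_prs
mcp_prompt_command "docs.internal api" "summary"   # /mcp__docs_internal_api__summary
```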

## Managed MCP configuration

For organizations that need centralized control over which MCP servers users can connect to, see [Managed MCP configuration](/docs/en/managed-mcp). It covers deploying a fixed server set with `managed-mcp.json`, providing servers to every user with `managedMcpServers`, restricting servers with `allowedMcpServers` and `deniedMcpServers`, and what users see when a server is blocked.