# Connect to MCP servers
Source: https://code.claude.com/docs/en/mcp-quickstart

Add an MCP server to Claude Code, verify the connection, and find the configuration on disk.

The [Model Context Protocol (MCP)](https://modelcontextprotocol.io/introduction) lets Claude Code use tools beyond its built-in set, such as searching an issue tracker, querying a database, or controlling a web browser. These tools come from MCP servers, which run on your machine or as hosted services.

This guide walks you through connecting one MCP server end to end with the Claude Code CLI. By the end, you'll have a server connected and responding, know where its configuration lives on disk, and know how to fix the most common connection errors.

> [!NOTE]
>
> You can also add MCP servers from other surfaces, including the desktop app, VS Code, and the web. See [Connect from other surfaces](#connect-from-other-surfaces).

For every way to connect and configure MCP servers in Claude Code, see the [MCP reference](/docs/en/mcp).

## Before you begin

Make sure you have:

* [Claude Code installed](/docs/en/quickstart) and authenticated
* A terminal open in a project directory. Any directory works, including an empty one.

## Add and verify a server

The example below connects to the [Claude Code documentation MCP server](https://code.claude.com/docs/mcp), a hosted server with full-text search over the Claude Code docs. It doesn't require authentication or any special configuration, so it's a good first server for testing the setup flow.

The steps are the same for any server: add it, check the connection status, then use it in a session, with an optional cleanup step at the end. Some servers add a step, like a browser sign-in, shown in [Additional MCP server examples](#additional-mcp-server-examples). For more servers to connect, browse the [Anthropic Directory](/docs/en/mcp#find-and-build-mcp-servers).

**1. Add the MCP server**

Register the server with Claude Code. Run this in your terminal, not inside a `claude` session: you're configuring the server before starting a conversation.

```bash theme={null}
claude mcp add --transport http claude-code-docs https://code.claude.com/docs/mcp
```

The parts of the command:

* `claude mcp add`: registers a server with Claude Code.
* `--transport http`: the server is hosted at a URL rather than run as a local process.
* `claude-code-docs`: a name you make up. Calling the same server `docs` would work identically. Claude Code uses whatever name you pick to label the server's tools in Claude's output and to refer to the server in commands like `claude mcp remove`.
* `https://code.claude.com/docs/mcp`: the URL where the server is hosted.

The command prints a confirmation like `Added HTTP MCP server claude-code-docs with URL: https://code.claude.com/docs/mcp to local config`, followed by a `File modified:` line showing the configuration file it wrote. The `local config` part means the server is registered only for you and only in this project: if you start Claude Code in a different project, this server isn't active there. To register a server once for all your projects, add it at user scope, as covered in [Change server scope](#change-server-scope).

**2. Check the connection status**

Confirm the server appears in your server list and check its status:

```bash theme={null}
claude mcp list
```

The server appears with a status indicator:

| Status | Meaning |
| :- | :- |
| `✔ Connected` | Ready to use. This is what you should see for `claude-code-docs` |
| `! Connected · tools fetch failed` | The server connected but couldn't list its tools. Run `claude mcp get <name>` for the error detail |
| `! Needs authentication` | The server is reachable but needs a browser sign-in, or a token passed with `--header`. See [Connect a server that requires sign-in](#connect-a-server-that-requires-sign-in) |
| `✘ Failed to connect` | The server didn't respond. See [Troubleshooting](#troubleshooting) |
| `✘ Connection error` | The connection attempt threw an error. See [Troubleshooting](#troubleshooting) |
| ``⏸ Pending approval (run `claude` here and approve when asked)`` | A project-scoped server you haven't approved yet. See [Edit .mcp.json directly](#edit-mcp-json-directly) |
| `⊘ Disabled for this project (re-enable via /mcp)` | A server turned off for this project by the project's `disabledMcpServers` list. See [Disable a server without removing it](/docs/en/mcp#disable-a-server-without-removing-it) |
| `✘ Blocked by enterprise managed policy` | One of your organization's policies blocks this server, so Claude Code won't connect. Ask your administrator which policy. See [Server status](/docs/en/mcp#server-status) |

Some legacy Windows consoles, such as the default console on Windows 10, don't support these Unicode glyphs and show `√` and `×` in place of `✔` and `✘`.
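
If you want to check the status from a script, matching the word `Connected` alone isn't enough, because `! Connected · tools fetch failed` contains it too. The sketch below matches the glyph as well. The `mcp_connected` helper is hypothetical.

```bash theme={null}
# Hypothetical helper: succeeds only when the named server is fully connected.
# Reads `claude mcp list` output on stdin.
mcp_connected() {
  # Accept both the Unicode glyph and the legacy Windows console fallback.
  grep -F -- "$1" | grep -qE '(✔|√) Connected'
}
```

For example, `claude mcp list | mcp_connected claude-code-docs && echo ready` should print `ready` only when the server is usable.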

**3. Use the server**

Start a session and ask Claude to use the new server by name:

```bash theme={null}
claude
```

```text wrap theme={null}
Use the claude-code-docs server to look up what MCP_TIMEOUT does
```

> [!NOTE]
>
> You don't normally need to name a server in your prompt, since Claude chooses relevant tools on its own. Naming it here guarantees the demonstration goes through the new server rather than another tool, such as web fetch, that could answer the same question.

If Claude Code asks for permission the first time Claude calls the server, approve it. The tool call in Claude's output is labeled with the server name, which is how you confirm the answer came from the MCP server rather than Claude's built-in knowledge.

**4. Remove the server**

This step is optional. When you're done experimenting, you can remove the server:

```bash theme={null}
claude mcp remove claude-code-docs
```

The command confirms with `Removed MCP server "claude-code-docs" from local config` and a `File modified:` line showing the file it updated.

> [!NOTE]
>
> Each connected server takes some space in [Claude's context window](/docs/en/how-claude-code-works#the-context-window) because its tool names and server instructions load into every session. Removing servers you no longer use keeps that space free.

## Where servers are saved

The `claude mcp add` command writes the server's details to a configuration file. By default it registers the server at `local` scope: private to you, active only in the current project. Pass `--scope user` to register it once for all your projects, or `--scope project` to share it with teammates. [Change server scope](#change-server-scope) walks through both.

> [!NOTE]
>
> `claude mcp add` works the same in every shell, including PowerShell and Command Prompt. Inside a `claude` session, use the `/mcp` command to check and manage servers you've already added.

There are other ways to add a server, each with its own section:

* [Add a local server](#add-a-local-server): run a program on your machine instead of connecting to a URL.
* [Edit `.mcp.json` directly](#edit-mcp-json-directly): write the JSON entry yourself instead of using the command.
* [Connect a server that requires sign-in](#connect-a-server-that-requires-sign-in): add a hosted server that needs a browser sign-in before its tools work.

### Find your configuration on disk

The `claude mcp add` command writes the server to one of three scopes, stored across two files, depending on the `--scope` flag. You don't need to edit these files directly, but knowing where they are helps with debugging and version control.

| Scope | File | Available to |
| :- | :- | :- |
| `local` | `~/.claude.json`, under the entry for this project | Only you, only this project. The default |
| `project` | `.mcp.json` in your project root | Everyone who clones the project |
| `user` | `~/.claude.json`, under the top-level `mcpServers` key | Only you, all projects |

The path to `~/.claude.json` differs in these cases:

* **On Windows**: `%USERPROFILE%\.claude.json`, typically `C:\Users\YourName\.claude.json`
* **With [`CLAUDE_CONFIG_DIR`](/docs/en/env-vars) set in your shell**: `.claude.json` inside that directory
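
The scope table and the `CLAUDE_CONFIG_DIR` rule combine into a short lookup. This is a minimal sketch for a POSIX-style shell such as bash on macOS, Linux, or WSL. The `mcp_config_file` helper is hypothetical, and it assumes the current directory is the project root unless you pass another one.

```bash theme={null}
# Hypothetical helper: print the file that stores servers for a given scope.
# Usage: mcp_config_file <local|project|user> [project-root]
mcp_config_file() {
  case "$1" in
    # Local and user scope share one file. CLAUDE_CONFIG_DIR replaces $HOME when set.
    local|user) echo "${CLAUDE_CONFIG_DIR:-$HOME}/.claude.json" ;;
    # Assumption: the current directory is the project root if none is given.
    project) echo "${2:-$PWD}/.mcp.json" ;;
    *) echo "unknown scope: $1" >&2; return 1 ;;
  esac
}

mcp_config_file user
```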

Run `claude mcp get <name>`, for example `claude mcp get claude-code-docs`, to see which scope contains a server's definition. For how the scopes interact when the same server is defined in more than one, see [Scope hierarchy and precedence](/docs/en/mcp#scope-hierarchy-and-precedence).

## Change server scope

A server's scope is fixed when you add it, so changing scope means removing the entry and re-adding it at the new one. Both cases below start by removing the local entry from the first walkthrough, so the server has only one definition. If you already removed it at the end of that walkthrough, skip this command:

```bash theme={null}
claude mcp remove claude-code-docs --scope local
```
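
If you change scopes often, the remove and re-add steps can be chained. The sketch below does that for HTTP servers using the `claude mcp` commands from this guide. The `rescope_http_server` function is a hypothetical helper, and it assumes the server needs no extra flags such as `--header`.

```bash theme={null}
# Hypothetical helper: move an HTTP server from one scope to another.
# Usage: rescope_http_server <name> <url> <from-scope> <to-scope>
# Assumption: the server needs no extra flags such as --header.
rescope_http_server() {
  local name="$1" url="$2" from="$3" to="$4"
  # Re-add only if the removal succeeded.
  claude mcp remove "$name" --scope "$from" &&
    claude mcp add --scope "$to" --transport http "$name" "$url"
}
```

For example, `rescope_http_server claude-code-docs https://code.claude.com/docs/mcp local user` moves the docs server to user scope. The `&&` stops the sequence if the removal fails, which avoids leaving the server defined in two scopes.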

### Use a server in all your projects

Re-add the server at `user` scope to make it active in every project you open, still private to you:

```bash theme={null}
claude mcp add --scope user --transport http claude-code-docs https://code.claude.com/docs/mcp
```

### Share a server with your team

Re-add the server at `project` scope, which writes to `.mcp.json` in the project root:

```bash theme={null}
claude mcp add --scope project --transport http claude-code-docs https://code.claude.com/docs/mcp
```

Commit `.mcp.json` to version control. Teammates who clone the repository and start Claude Code see a prompt to approve the server. Once they approve it, the server connects for them too.
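
Sharing only works if the file reaches the repository, so it can help to confirm that an ignore rule isn't hiding it. A minimal sketch, assuming you use Git and run it from the project root. The `commit_mcp_config` name and the commit message are placeholders.

```bash theme={null}
# Hypothetical helper: commit .mcp.json unless an ignore rule excludes it.
# Assumption: run from the root of a Git repository.
commit_mcp_config() {
  # `git check-ignore -q` exits 0 when the path is ignored.
  if git check-ignore -q .mcp.json; then
    echo ".mcp.json is ignored. Update your ignore rules first." >&2
    return 1
  fi
  # Commit only this file and leave other staged changes out of the commit.
  git add .mcp.json && git commit -m "Add project MCP servers" -- .mcp.json
}
```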

## Additional MCP server examples

The first walkthrough used a hosted server that connects without any sign-in. The examples below cover the other two common setups, a local server and a server that requires sign-in, with the same flow: add, check, use.

### Add a local server

A local stdio server is a program Claude Code starts as a subprocess on your machine, rather than a service it reaches over a URL. Use one for tools that need access to local resources like a browser, your filesystem, or a database socket.

The [Playwright MCP server](https://github.com/microsoft/playwright-mcp) is a good one to try: it gives Claude a browser it can navigate, click, and read, and it needs no account. It runs through `npx`, so it requires [Node.js](https://nodejs.org/en/download) 18 or later.
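
To confirm the Node.js requirement before you add the server, you can compare the major version that `node --version` reports against 18. The `node_is_new_enough` function below is a hypothetical helper that assumes the usual `vMAJOR.MINOR.PATCH` format.

```bash theme={null}
# Hypothetical helper: succeeds when a Node.js version string is 18 or later.
# Assumption: the input looks like "v20.11.1".
node_is_new_enough() {
  local major="${1#v}"    # Drop the leading "v".
  major="${major%%.*}"    # Keep only the part before the first dot.
  [ "${major:-0}" -ge 18 ]  # An empty string, such as a missing node, counts as 0.
}
```

Run it as `node_is_new_enough "$(node --version)" || echo "Install Node.js 18 or later"`.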

**1. Add the Playwright server**

Register the server with the command Claude Code should run to start it:

```bash theme={null}
claude mcp add playwright -- npx -y @playwright/mcp@latest
```

This command differs from the hosted example in three ways:

* There's no `--transport` flag, because local servers use the default `stdio` transport.
* Everything after the `--` separator is the command Claude Code runs to start the server.
* `-y` tells `npx` to install the package without prompting.

The command prints a confirmation like `Added stdio MCP server playwright with command: npx -y @playwright/mcp@latest to local config`, followed by a `File modified:` line showing the configuration file it wrote.

Playwright drives whichever Chrome is already installed on your machine. To use a different browser, append `--browser` with the browser name, for example `--browser firefox`, after `@playwright/mcp@latest`.
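
Position matters here: `--browser` belongs to the Playwright server, not to `claude mcp add`, so it goes after the `--` separator. The sketch below shows the full command wrapped in a hypothetical `add_playwright` helper, assuming no server named `playwright` exists yet at the same scope.

```bash theme={null}
# Hypothetical helper: register Playwright with a specific browser.
# Assumption: no server named "playwright" exists yet at this scope.
add_playwright() {
  # Everything after `--`, including --browser, is part of the server's command.
  claude mcp add playwright -- npx -y @playwright/mcp@latest --browser "$1"
}
```

For example, `add_playwright firefox` registers the server with `--browser firefox`.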

**2. Check the connection**

The `Added` confirmation means the entry was saved, not that the command runs. Check the connection:

```bash theme={null}
claude mcp list
```

The first check can show `✘ Failed to connect` while `npx` downloads the package, so wait a moment and run it again. Once the download finishes, the status changes to `✔ Connected`. If it still shows `✘ Failed to connect` after a couple of retries, see [Troubleshooting](#troubleshooting).
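
The wait-and-retry step can be scripted as a polling loop. This is a sketch: `wait_for_mcp` is a hypothetical helper, and the defaults of 5 attempts and 10 seconds are arbitrary.

```bash theme={null}
# Hypothetical helper: poll until a server connects or the attempts run out.
# Usage: wait_for_mcp <name> [attempts] [seconds-between-attempts]
wait_for_mcp() {
  local name="$1" tries="${2:-5}" delay="${3:-10}"  # Defaults are arbitrary.
  while [ "$tries" -gt 0 ]; do
    if claude mcp list | grep -F -- "$name" | grep -qE '(✔|√) Connected'; then
      return 0
    fi
    tries=$((tries - 1))
    # Skip the pause after the final attempt.
    if [ "$tries" -gt 0 ]; then sleep "$delay"; fi
  done
  return 1
}
```

For example, `wait_for_mcp playwright || echo "Still not connected"` gives `npx` time to finish the download before reporting a failure.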

**3. Use the browser**

Start a `claude` session and give Claude a task that needs the browser:

```text wrap theme={null}
Use playwright to open https://example.com and tell me the page title
```

A browser window opens so you can watch it work, and the tool calls in Claude's output are labeled with the `playwright` server name and the action, like `browser_navigate`.

Try pointing it at your local dev server to check that a page still renders after a change, or have it walk through a bug report step by step.

### Connect a server that requires sign-in

Hosted services like Sentry, Linear, and Notion run their MCP servers behind OAuth: you add the server's URL, then sign in through your browser.

The steps below use Sentry as the example. To connect a different service, substitute its URL, which you can find in the [Anthropic Directory](/docs/en/mcp#find-and-build-mcp-servers) or the service's documentation.

**1. Add the server**

The `add` command is the same as for the docs server, with Sentry's URL:

```bash theme={null}
claude mcp add --transport http sentry https://mcp.sentry.dev/mcp
```

After adding, `claude mcp list` shows the server with `! Needs authentication`. That's expected: the next step completes the sign-in.

**2. Authenticate in your browser**

Start a Claude Code session and open the MCP panel:

```text wrap theme={null}
/mcp
```

Select `sentry` from the list, press Enter, and choose `Authenticate`. Your browser opens to Sentry's sign-in page. Approve the connection there.

Back in Claude Code, the server's status changes to connected. If sign-in fails or the browser doesn't open, see [Troubleshooting](#troubleshooting).

**3. Use the server**

Ask Claude something that needs the service, like `What Sentry projects do I have access to?`, and look for tool calls labeled with the `sentry` server name in its output.

Servers that authenticate with a static token instead of OAuth take the token at add time with `--header "Authorization: Bearer <token>"`. See the [GitHub example](/docs/en/mcp#example-connect-to-github-for-code-reviews) for a worked version.
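
A minimal sketch of the token form, reading the token from an environment variable so you don't type it into the `claude mcp add` command. The helper name, the server name `example`, the URL, and the `EXAMPLE_TOKEN` variable are all placeholders, so substitute the values from your service's documentation.

```bash theme={null}
# Hypothetical helper: add an HTTP server that expects a static bearer token.
# Assumption: the name, URL, and EXAMPLE_TOKEN variable are placeholders.
add_token_server() {
  # Stop early instead of saving a header with an empty token.
  if [ -z "${EXAMPLE_TOKEN:-}" ]; then
    echo "Set EXAMPLE_TOKEN first" >&2
    return 1
  fi
  # The quotes keep the whole header as a single argument.
  claude mcp add --transport http example https://mcp.example.com/mcp \
    --header "Authorization: Bearer $EXAMPLE_TOKEN"
}
```

Your shell expands the variable before Claude Code sees it, so expect the token itself to be saved in the configuration file. For that reason, avoid combining this form with `--scope project`, which writes to a file you commit.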

## Edit .mcp.json directly

Every file in the [scope table](#find-your-configuration-on-disk) uses the same JSON format for server entries. This section edits `.mcp.json`, the project-scope file. It's the one most worth writing by hand because it's checked into the repository, where it doubles as configuration-as-code for your team.

Create `.mcp.json` in your project root. The example below defines two of the servers from this guide: the hosted docs server, reached over HTTP, and the Playwright server, run as a local `stdio` process:

```json theme={null}
{
  "mcpServers": {
    "claude-code-docs": {
      "type": "http",
      "url": "https://code.claude.com/docs/mcp"
    },
    "playwright": {
      "type": "stdio",
      "command": "npx",
      "args": ["-y", "@playwright/mcp@latest"]
    }
  }
}
```

The fields differ by server type:

* For HTTP servers, `url` is the endpoint Claude Code connects to.
* For stdio servers, `command` is the program Claude Code runs and `args` is the list of arguments passed to it.

After saving the file, start a new Claude Code session in the project. Claude Code reads `.mcp.json` at startup.
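
Because the file is only read at startup, a quick syntax check before restarting can save a round trip. The sketch below assumes `python3` is installed and uses its built-in `json.tool` module. The `check_mcp_json` helper is hypothetical, and it doesn't validate individual server entries.

```bash theme={null}
# Hypothetical helper: catch basic mistakes in a hand-written .mcp.json.
# Assumption: python3 is on your PATH.
check_mcp_json() {
  local file="${1:-.mcp.json}"
  # json.tool exits non-zero on invalid JSON, such as a trailing comma.
  python3 -m json.tool "$file" > /dev/null || return 1
  # Rough check that the key appears somewhere in the file.
  if ! grep -q '"mcpServers"' "$file"; then
    echo "No mcpServers key found in $file" >&2
    return 1
  fi
}
```

Run `check_mcp_json` from the project root. For problems inside a specific entry, rely on the parse warning in the `claude mcp list` output.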

If Claude Code asks you to approve the servers, approve them. If you dismissed the prompt, run `claude mcp reset-project-choices` and restart Claude Code to see it again. Then run `/mcp` and check that the servers show as connected. If one shows an error instead, see [Troubleshooting](#troubleshooting).

## Connect from other surfaces

This guide uses the `claude mcp` CLI commands, but every Claude Code surface can connect to MCP servers:

* **Claude Code desktop app**: add servers through the [Connectors UI](/docs/en/desktop#connect-external-tools).
* **Claude Desktop chat app**: a separate app from Claude Code. To copy servers from its `claude_desktop_config.json` into the CLI, run `claude mcp add-from-claude-desktop` on macOS or WSL.
* **VS Code**: see [Connect to external tools with MCP](/docs/en/vs-code-guide#connect-to-external-tools-with-mcp).
* **Cloud sessions**: commit a `.mcp.json` to your repository, and a session with one repository loads it. Cloud threads in a [project](/docs/en/claude-projects#what-threads-pick-up-from-your-repositories) are the exception: they use your claude.ai connectors instead. See [Edit .mcp.json directly](#edit-mcp-json-directly) and [What carries over from your setup](/docs/en/cloud-environments#what-carries-over-from-your-setup).
* **Claude.ai**: connectors you add at [claude.ai/customize/connectors](https://claude.ai/customize/connectors) load automatically in the CLI when you sign in with that account. See [Use MCP servers from Claude.ai](/docs/en/mcp#use-mcp-servers-from-claude-ai).

## Troubleshooting

If a server doesn't connect, check its status with `/mcp` inside a session or `claude mcp list` from your shell, then match the symptom below. The `/mcp` panel also lets you reconnect or authenticate without leaving the session.

> [accordion] /mcp shows No MCP servers
>
> Claude Code didn't find any servers for the current directory. The most common causes:
>
> * You ran `claude mcp add` from a different project. Local-scoped servers are tied to the project where you added them: the repository root, or the exact directory if you weren't in a git repository. Re-add the server from the project you're in now, or add it with `--scope user` so it isn't tied to a project.
> * You edited a configuration file at the wrong path. The correct files are `~/.claude.json` and `<project>/.mcp.json`. Claude Code doesn't read paths such as `~/.claude/.mcp.json`, `~/.claude/config/mcp.json`, `~/.claude/mcp.json`, or `%APPDATA%\Claude\mcp.json`. For user-scoped servers, run `claude mcp add --scope user`, which writes to the `mcpServers` key in `~/.claude.json`; for project-scoped servers, edit `.mcp.json` at the project root.
> * You wrote a malformed entry in `.mcp.json`. Claude Code skips that entry and still loads the others. Run `claude mcp list` from your shell and look for the parse warning, which names the offending field.
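
To rule out the wrong-path cause quickly, you can check whether any of the unread files exist in your home directory. The `find_unread_mcp_configs` helper below is hypothetical. It covers only the home-directory paths listed above, not the Windows `%APPDATA%` path or other locations.

```bash theme={null}
# Hypothetical helper: list config files at paths Claude Code doesn't read.
# Assumption: only the home-directory paths named in this guide are checked.
find_unread_mcp_configs() {
  local candidate
  for candidate in \
    "$HOME/.claude/.mcp.json" \
    "$HOME/.claude/config/mcp.json" \
    "$HOME/.claude/mcp.json"; do
    if [ -f "$candidate" ]; then echo "$candidate"; fi
  done
}

find_unread_mcp_configs
```

If it prints a path, re-add the servers from that file with `claude mcp add` or move them into the project's `.mcp.json`.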

> [accordion] Status shows Failed to connect or Connection error
>
> Both statuses mean the server didn't start or the URL didn't respond. They can also appear for HTTP servers that reject the token you configured in `headers.Authorization`. A server that wants a token you haven't configured shows `! Needs authentication` instead, as covered in [Connect a server that requires sign-in](#connect-a-server-that-requires-sign-in).
>
> Your first step depends on which status you see:
>
> * `Failed to connect`: start with the failure detail on the status itself. `claude mcp list` and `claude mcp get <name>` show the HTTP status or error code and any error text the server returned, which often names the problem directly, such as a missing header or a rejected token. Before v2.1.219, `Failed to connect` showed only the bare status, and you needed the curl and command checks later in this section to find the cause.
> * `Connection error`: Claude Code appends no detail to this status on any version, so go straight to the curl and command checks later in this section.
>
> If the detail points to a credential or URL, also check the warnings in the `claude mcp list` output. Claude Code flags config values with hidden leading or trailing whitespace, a common cause of authentication failures after pasting a token.
>
> If an HTTP server returns `404 Not Found`, Claude Code shows `MCP endpoint not found at <origin>. Check the URL in your MCP config.` when you select the server in `/mcp`. The message names the URL's origin, such as `https://mcp.example.com`, without its path, so run `claude mcp get <name>` to see the full URL you configured. Compare its path to the server's documented MCP endpoint path, then run `claude mcp remove <name>` and re-add with the correct URL. Before v2.1.219, the message included the URL's path as well, and before v2.1.191, a `404` showed a generic `Error POSTing to endpoint` message without the URL.
>
> For HTTP servers, confirm the URL is reachable from your machine:
>
> ```bash theme={null}
> curl -I https://mcp.sentry.dev/mcp
> ```
>
> In PowerShell, use `curl.exe` instead of `curl`. Windows PowerShell aliases `curl` to `Invoke-WebRequest`, and `curl.exe` sends the request through the real curl binary.
>
> The response tells you which kind of problem you have:
>
> * A `404` or `405`: the server is up. Many MCP endpoints answer only POST requests, so this still confirms the URL is reachable from your machine.
> * A `401` or `403`: the server is up and you need to authenticate. Use the browser sign-in in [Connect a server that requires sign-in](#connect-a-server-that-requires-sign-in), or for servers that take a token instead, like GitHub's, pass it with `--header "Authorization: Bearer <token>"` on the `claude mcp add` command.
> * No response at all: check the URL and your network.
>
> For stdio servers, run the configured command directly in your terminal to see the underlying error. For the Playwright server from this guide, run:
>
> ```bash theme={null}
> npx -y @playwright/mcp@latest
> ```
>
> What happens next tells you where the problem is:
>
> * The command starts and waits for input: the server itself works.
>
>   Run `claude mcp get <name>` and confirm the command shown there matches what you just ran. If the command shown differs from what you typed, you likely omitted the `--` separator before the server command. Remove the server and re-add it with `--` in place. If you wrote `.mcp.json` by hand, check its syntax and location. Before v2.1.285, `claude mcp get` printed no `Command` line for a stdio entry saved without a `type` field, such as a hand-written `.mcp.json` entry. On those versions, run `claude mcp list` instead, which prints the command line either way.
> * The command errors: the message names what's missing, such as Node.js or a browser.
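
The HTTP check above can be sketched as a small script that maps the response code to a next step. Both helper names are hypothetical, the 10-second limit is arbitrary, and codes the guide doesn't cover are printed as-is.

```bash theme={null}
# Hypothetical helper: translate an HTTP status code into a next step.
explain_http_code() {
  case "$1" in
    404|405) echo "reachable" ;;
    401|403) echo "reachable, needs authentication" ;;
    000)     echo "no response, check the URL and your network" ;;
    *)       echo "responded with HTTP $1" ;;
  esac
}

# Hypothetical helper: send a HEAD request and explain the result.
# curl prints 000 for %{http_code} when it receives no HTTP response.
probe_mcp_url() {
  explain_http_code "$(curl -s -I -o /dev/null --max-time 10 -w '%{http_code}' "$1")"
}
```

Run it as `probe_mcp_url https://mcp.sentry.dev/mcp`, substituting your server's URL.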

> [accordion] Connection timed out at startup
>
> The server took longer than the startup timeout. A stdio server's first run can be slow while `npx` downloads the package.
>
> Increase the limit with the [`MCP_TIMEOUT`](/docs/en/env-vars) environment variable, in milliseconds:
>
> ```bash theme={null}
> MCP_TIMEOUT=120000 claude
> ```
>
> In PowerShell, set the variable before the command on the same line:
>
> ```powershell theme={null}
> $env:MCP_TIMEOUT = "120000"; claude
> ```
>
> Before v2.1.299, some connections to running HTTP servers timed out at startup regardless of `MCP_TIMEOUT`. If you use one of those versions and a running HTTP server still times out after you raise the limit, [update Claude Code](/docs/en/setup#update-claude-code).
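
Because `MCP_TIMEOUT` is in milliseconds, passing a value in seconds by mistake makes the limit far too short. One way to avoid that is a wrapper that does the conversion. The `claude_with_timeout` function is a hypothetical helper that assumes a whole number of seconds.

```bash theme={null}
# Hypothetical helper: start claude with a startup timeout given in seconds.
# Assumption: the first argument is a whole number of seconds.
claude_with_timeout() {
  local secs="$1"
  shift  # Pass any remaining arguments through to claude.
  MCP_TIMEOUT=$((secs * 1000)) claude "$@"
}
```

For example, `claude_with_timeout 120` is equivalent to `MCP_TIMEOUT=120000 claude`.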

> [accordion] Server already exists
>
> You've already added a server with that name at the same scope. Choose a different name, or remove the existing entry first:
>
> ```bash theme={null}
> claude mcp remove claude-code-docs
> ```
>
> If the name exists at more than one scope, `remove` reports `exists in multiple scopes`. Pass `--scope` to choose which copy to delete, for example `claude mcp remove claude-code-docs --scope local`.

> [accordion] Server connects but no tools appear
>
> Run `/mcp` inside a session and select the server to see its tool list. If the list is empty, the server started but didn't register any tools, which usually means it's missing a required environment variable such as an API key.
>
> Pass the variable with `--env KEY=value` on `claude mcp add`, or in the `env` field of the server's `.mcp.json` entry. The server's documentation lists the variables it needs.
>
> Before v2.1.302, `/mcp` showed the status `tools fetch failed` for a server using [protocol revision 2026-07-28](/docs/en/mcp#mcp-client-runtimes) that left `resultType`, `ttlMs`, or `cacheScope` out of its replies. If you use one of those versions and a server shows that status, [update Claude Code](/docs/en/setup#update-claude-code).
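
A minimal sketch of passing a required variable with `--env`. The helper name, the server name `example`, the package `example-mcp-server`, and the variable `EXAMPLE_API_KEY` are all placeholders, so use the names from your server's documentation.

```bash theme={null}
# Hypothetical helper: add a stdio server that needs an API key.
# Assumption: the server name, package, and variable name are placeholders.
add_server_with_key() {
  # --env is a `claude mcp add` flag, so it goes before the `--` separator.
  claude mcp add --env "EXAMPLE_API_KEY=$1" --transport stdio example \
    -- npx -y example-mcp-server
}
```

If the server is already registered, remove it first. In a hand-written `.mcp.json` entry, the equivalent is a field like `"env": { "EXAMPLE_API_KEY": "<key>" }` alongside `command` and `args`.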

> [accordion] Changes to .mcp.json don't take effect
>
> Claude Code reads `.mcp.json` at session start. Exit and restart the session after editing the file.
>
> If your servers still don't appear, run `claude mcp list` and look for a parse warning. Claude Code skips malformed entries and shows the offending field there.
>
> If you previously rejected the server when prompted, reset project approvals:
>
> ```bash theme={null}
> claude mcp reset-project-choices
> ```

> [accordion] OAuth sign-in fails or browser doesn't open
>
> Run `/mcp`, select the server, and choose `Authenticate` again. If the browser doesn't open automatically, copy the URL shown in the terminal and open it manually. See [Authenticate with remote MCP servers](/docs/en/mcp#authenticate-with-remote-mcp-servers) for fixed callback ports and pre-configured credentials.

## Next steps

With one server connected, explore the rest of what MCP enables:

* [Find more MCP servers](/docs/en/mcp#find-and-build-mcp-servers) in the Anthropic Directory
* [Share servers with your team](/docs/en/mcp#mcp-installation-scopes) using installation scopes
* [Manage MCP access for an organization](/docs/en/managed-mcp) with managed settings and policy controls
* [Reference MCP resources](/docs/en/mcp#use-mcp-resources) in prompts with @ mentions
* [Run MCP prompts as commands](/docs/en/mcp#use-mcp-prompts-as-commands) from the `/` menu
* [Build your own server](https://modelcontextprotocol.io/quickstart/server) with the MCP SDK