# How Claude remembers your project
Source: https://code.claude.com/docs/en/memory

Give Claude persistent instructions with CLAUDE.md or AGENTS.md files, and let Claude accumulate learnings automatically with auto memory.

Each Claude Code session begins with a fresh context window. CLAUDE.md files and auto memory carry knowledge across sessions:

* **CLAUDE.md files**: instructions you write to give Claude persistent context. Claude can also read a repository's [`AGENTS.md` files](#agents-md) in place of CLAUDE.md
* **Auto memory**: notes Claude writes itself based on your corrections and preferences

This page covers how to:

* [Write and organize CLAUDE.md files](#claude-md-files)
* [Use an existing AGENTS.md](#agents-md) as your project instructions
* [Scope rules to specific file types](#organize-rules-with-claude/rules/) with `.claude/rules/`
* [Configure auto memory](#auto-memory) so Claude takes notes automatically
* [Troubleshoot](#troubleshoot-memory-issues) when instructions aren't being followed

## CLAUDE.md vs auto memory

Use CLAUDE.md files when you want to guide Claude's behavior. Auto memory lets Claude learn from your corrections without manual effort.

| | CLAUDE.md files | Auto memory |
| :- | :- | :- |
| **Who writes it** | You | Claude |
| **What it contains** | Instructions and rules | Learnings and patterns |
| **Scope** | Project, user, or org | Per repository, shared across worktrees |
| **Loaded into** | Every session | Sessions with [auto memory on](#enable-or-disable-auto-memory), up to the first 200 lines or 25KB of [`MEMORY.md`](#how-it-works) |
| **Use for** | Coding standards, workflows, project architecture | Your preferences, corrections you give Claude, project context Claude can't derive from the code |

Subagents can also maintain their own auto memory. See [subagent configuration](/docs/en/sub-agents#enable-persistent-memory) for details.

Claude treats CLAUDE.md files and auto memory as context, not as enforced configuration. To block an action regardless of what Claude decides, use a [PreToolUse hook](/docs/en/hooks-guide). The more specific and concise your instructions, the more consistently Claude follows them.

## CLAUDE.md files

CLAUDE.md files are markdown files that give Claude persistent instructions for a project, your personal workflow, or your entire organization. You write these files in plain text; Claude reads them at the start of every session. If your repository uses `AGENTS.md` instead, see [AGENTS.md](#agents-md).

### When to add to CLAUDE.md

Treat CLAUDE.md as the place you write down what you'd otherwise re-explain. Add to it when:

* Claude makes the same mistake a second time
* A code review catches something Claude should have known about this codebase
* You type the same correction or clarification into chat that you typed last session
* A new teammate would need the same context to be productive

Keep it to facts Claude should hold in every session: build commands, conventions, project layout, "always do X" rules. If an entry is a multi-step procedure or only matters for one part of the codebase, move it to a [skill](/docs/en/skills) or a [path-scoped rule](#organize-rules-with-claude/rules/) instead. The [extension overview](/docs/en/features-overview#build-your-setup-over-time) covers when to use each mechanism.

### Choose where to put CLAUDE.md files

CLAUDE.md files can live in several locations, each with a different scope. The table below lists them in load order, from broadest scope to most specific, so a project instruction appears in context after a user instruction.

| Scope | Location | Purpose | Use case examples | Shared with |
| - | - | - | - | - |
| **Managed policy** | macOS: `/Library/Application Support/ClaudeCode/CLAUDE.md`<br />Linux and WSL: `/etc/claude-code/CLAUDE.md`<br />Windows: `C:\Program Files\ClaudeCode\CLAUDE.md` | Organization-wide instructions managed by IT/DevOps | Company coding standards, security policies, compliance requirements | All users in organization |
| **User instructions** | `~/.claude/CLAUDE.md`, or `CLAUDE.md` in the directory you set as [`CLAUDE_CONFIG_DIR`](/docs/en/env-vars#variables) | Personal preferences for all projects | Code styling preferences, personal tooling shortcuts | Only you (all projects) |
| **Project instructions** | `./CLAUDE.md` or `./.claude/CLAUDE.md`. See [AGENTS.md](#agents-md) for when `./AGENTS.md` loads instead of or alongside them | Team-shared instructions for the project | Project architecture, coding standards, common workflows | Team members via source control |
| **Local instructions** | `./CLAUDE.local.md` | Personal project-specific preferences; add to `.gitignore` | Your sandbox URLs, preferred test data | Only you (current project) |

CLAUDE.md and CLAUDE.local.md files in the directory hierarchy above the working directory are loaded at launch. Files in subdirectories load on demand. See [How CLAUDE.md files load](#how-claude-md-files-load) for when they load and the full resolution order.

For large projects, you can break instructions into topic-specific files using [project rules](#organize-rules-with-claude/rules/). Rules let you scope instructions to specific file types or subdirectories.

### Set up a project CLAUDE.md

A project CLAUDE.md can be stored in either `./CLAUDE.md` or `./.claude/CLAUDE.md`. Create this file and add instructions that apply to anyone working on the project: build and test commands, coding standards, architectural decisions, naming conventions, and common workflows. These instructions are shared through version control, so focus on project-level standards rather than personal preferences.
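
As a minimal sketch, a starter file might look like this. It assumes an npm project with a hypothetical `npm run build` script, and it writes to a scratch directory that stands in for your repository root:

```bash
# Assumption: a scratch directory stands in for your repository root.
project=$(mktemp -d)

# The quoted delimiter stops the shell from interpreting the backticks.
# `npm run build` is a hypothetical script; use your project's real commands.
cat > "$project/CLAUDE.md" <<'EOF'
# Build and test
- Build with `npm run build`
- Run `npm test` before committing

# Conventions
- Use 2-space indentation
- API handlers live in `src/api/handlers/`
EOF
```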

To confirm the file loaded, run [`/context all`](/docs/en/commands#all-commands) in a new session and check the list under **Memory files**.

> [!TIP]
>
> Run `/init` to generate a starting CLAUDE.md automatically. Claude analyzes your codebase and creates a file with build commands, test instructions, and project conventions it discovers. If a CLAUDE.md already exists, `/init` suggests improvements rather than overwriting it. Refine from there with instructions Claude wouldn't discover on its own.
>
> For an interactive multi-phase flow instead, set the `CLAUDE_CODE_NEW_INIT` environment variable to `1` before you run `/init`. Set it in your shell or in the `env` block of a settings file, as shown in [Set environment variables](/docs/en/env-vars#set-environment-variables). With it set, `/init` asks which artifacts to set up: CLAUDE.md files, skills, and hooks. It then explores your codebase with a subagent, fills in gaps via follow-up questions, and presents a reviewable proposal before writing any files. The variable only changes how `/init` runs, so you can leave it set.
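
A minimal sketch of setting `CLAUDE_CODE_NEW_INIT` in your shell, assuming Bash or Zsh:

```bash
# Export the variable so that programs launched from this shell inherit it.
export CLAUDE_CODE_NEW_INIT=1
# Next, start Claude Code from this shell and type /init in the session.
```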

### Write effective instructions

Claude treats CLAUDE.md files as context, not enforced configuration, so how you write instructions affects how reliably Claude follows them. Write instructions that are concrete enough to verify:

* "Use 2-space indentation" instead of "Format code properly"
* "Run `npm test` before committing" instead of "Test your changes"
* "API handlers live in `src/api/handlers/`" instead of "Keep files organized"

Keep your files short, organized, and consistent:

* **Size**: target under 200 lines per CLAUDE.md file. Longer files consume more context and reduce adherence. Move instructions that matter for only part of the codebase into [path-scoped rules](#path-specific-rules), which load only when Claude works with matching files. [Imports](#import-additional-files) help you organize a long file but don't reduce its context cost, because imported files load together with the CLAUDE.md that imports them.
* **Structure**: group related instructions under markdown headers and bullets. Organized sections are easier for Claude to follow than dense paragraphs.
* **Consistency**: if two instructions contradict each other, Claude may pick one arbitrarily. Review your CLAUDE.md files, nested CLAUDE.md files in subdirectories, and [`.claude/rules/`](#organize-rules-with-claude/rules/) periodically to remove outdated or conflicting instructions. To have Claude find them for you, [run a prompt audit](#audit-your-instruction-files).
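
One rough way to check the size target is to count lines. This sketch uses a hypothetical `find_long_files` helper and scratch files, and it counts each file on its own:

```bash
# Hypothetical helper: print the line count and path of every CLAUDE.md
# under a directory that has 200 lines or more.
find_long_files() {
  find "$1" -type f -name 'CLAUDE.md' | while IFS= read -r file; do
    lines=$(($(wc -l < "$file")))  # arithmetic strips any padding from wc
    if [ "$lines" -ge 200 ]; then
      printf '%s\t%s\n' "$lines" "$file"
    fi
  done
}

# Scratch repository with one long file and one short file.
repo=$(mktemp -d)
mkdir -p "$repo/api"
seq 1 250 > "$repo/CLAUDE.md"
seq 1 40 > "$repo/api/CLAUDE.md"

find_long_files "$repo"  # reports only the 250-line file
```

The count leaves out imported files, so a short CLAUDE.md with large imports still costs more context than its own line count suggests.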

#### Audit your instruction files

To have Claude check your instruction files for outdated or conflicting content, run `/doctor prompt-audit` in a session. Claude looks for problems such as instructions written for older models, references to files or commands that don't exist, and files that contradict each other. You get a report of findings with proposed edits, and nothing in your files changes until you ask Claude to apply them.

By default, the audit covers your CLAUDE.md, CLAUDE.local.md, and AGENTS.md files, plus the rules, skills, commands, subagents, and output styles under `.claude/` and `~/.claude/`. To audit one file or directory instead, pass its path, for example `/doctor prompt-audit .claude/skills/deploy`.

The audit runs through the bundled `/claude-api` skill. It's unavailable while that skill is turned off in [`skillOverrides`](/docs/en/skills#override-skill-visibility-from-settings) or with [`disableBundledSkills`](/docs/en/settings-reference#disablebundledskills). `/doctor prompt-audit` requires Claude Code v2.1.283 or later.

### Import additional files

CLAUDE.md files can import additional files using `@path/to/import` syntax. Imported files are expanded and loaded into context alongside the CLAUDE.md that references them.

Relative paths resolve relative to the file containing the import, not the working directory. Imported files can recursively import other files, with a maximum depth of four hops.
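
The sketch below models those two rules. It is not Claude Code's parser: the `list_imports` helper and file names are hypothetical, and it assumes each import is a relative path on a line of its own.

```bash
# Hypothetical helper: print the files reached through @ imports.
# Assumption: every import is a relative path alone on its line.
list_imports() {
  local file=$1 depth=${2:-0} line target
  if [ "$depth" -ge 4 ]; then return 0; fi  # stop after four hops
  while IFS= read -r line; do
    case $line in
      @*)
        # Resolve against the importing file's folder, not the working directory.
        target="$(dirname "$file")/${line#@}"
        if [ -f "$target" ]; then
          echo "$target"
          list_imports "$target" $((depth + 1))
        fi
        ;;
    esac
  done < "$file"
}

repo=$(mktemp -d)
mkdir -p "$repo/docs"
echo '@docs/style.md' > "$repo/CLAUDE.md"
echo '@naming.md' > "$repo/docs/style.md"
echo 'Use camelCase for variables' > "$repo/docs/naming.md"

list_imports "$repo/CLAUDE.md"
```

Here `@naming.md` resolves to `docs/naming.md`, because the file that contains the import lives in `docs/`.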

> [!NOTE]
>
> On Windows, write import paths with forward slashes, as in `@C:/Users/me/docs/api-conventions.md`. If you separate folders with backslashes, the file isn't loaded.

To import a file whose path contains spaces, put a backslash before each space. A path wrapped in quotes isn't imported at all, with or without the backslashes.

This import loads a file from a folder named `Design Docs`:

```text theme={null}
- API conventions @Design\ Docs/api-conventions.md
```

Import parsing skips Markdown code spans and fenced code blocks. To mention a path in your CLAUDE.md without importing it, wrap it in backticks: writing `` `@README.md` `` keeps the text literal, while `@README.md` outside backticks imports the file.

To pull in a README, package.json, and a workflow guide, reference them with `@` syntax in your CLAUDE.md:

```text theme={null}
See @README.md for project overview and @package.json for available npm commands for this project.

# Additional Instructions
- git workflow @docs/git-instructions.md
```

For private per-project preferences, create a `CLAUDE.local.md` file at the project root. Add it to your `.gitignore` so it isn't committed.
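
A minimal sketch of both steps, assuming a scratch directory in place of your project root and a hypothetical sandbox URL:

```bash
# Assumption: a scratch directory stands in for your project root.
project=$(mktemp -d)

# The sandbox URL is a hypothetical example of a personal note.
cat > "$project/CLAUDE.local.md" <<'EOF'
# Personal notes
- My sandbox runs at http://localhost:3000
EOF

# Append the ignore entry only if an identical line isn't already there.
touch "$project/.gitignore"
grep -qxF 'CLAUDE.local.md' "$project/.gitignore" ||
  echo 'CLAUDE.local.md' >> "$project/.gitignore"
```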

If you work across multiple git worktrees of the same repository, a gitignored `CLAUDE.local.md` exists only in the worktree where you created it. To share personal instructions across worktrees, import a file from your home directory instead:

```text theme={null}
# Individual Preferences
- @~/.claude/my-project-instructions.md
```

> [!WARNING]
>
> An import in a project-level memory file is external when its path resolves outside your working directory, like the home directory import above. The first time you start an interactive terminal session in a project with external imports, Claude Code shows an approval dialog listing the files. If you decline, the imports stay disabled and the dialog doesn't appear again.
>
> Claude Code shows the dialog to protect you from files other people commit to a shared project. User-scope memory files, such as `~/.claude/CLAUDE.md` and `~/.claude/rules/`, are files you wrote yourself. Except in [Cowork](https://claude.com/product/cowork) sessions on your desktop, Claude Code loads their imports without the dialog and trusts them like the rest of your personal configuration.
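
To get a rough idea of which imports count as external, you can compare resolved paths. This sketch uses a hypothetical `import_scope` helper, resolves only the folder that holds the imported file, and may differ from Claude Code's own check:

```bash
# Hypothetical helper: print whether a path resolves inside a working directory.
# Assumption: resolving the parent folder is enough (file symlinks are ignored).
import_scope() {
  local workdir target_dir
  workdir=$(cd "$1" && pwd -P)
  target_dir=$(cd "$(dirname "$2")" && pwd -P)
  case $target_dir/ in
    "$workdir"/*) echo internal ;;
    *) echo external ;;
  esac
}

root=$(mktemp -d)
mkdir -p "$root/project/docs" "$root/shared"

import_scope "$root/project" "$root/project/docs/style.md"      # internal
import_scope "$root/project" "$root/project/../shared/style.md" # external
```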

### How CLAUDE.md files load

Claude Code loads `CLAUDE.md` and `CLAUDE.local.md` from your current working directory and the directories above it. If you start in `/app`, put your instructions in `/app/CLAUDE.md` instead of `/CLAUDE.md`, because Claude Code skips the filesystem root when it checks parent directories.

All discovered files are concatenated into context rather than overriding each other. Across the directory tree, content is ordered from the highest directory down to your working directory, so instructions closer to where you launched Claude are read last. Within each directory, `CLAUDE.local.md` is appended after `CLAUDE.md`, so your personal notes are the last thing Claude reads at that level.

Claude also discovers `CLAUDE.md` and `CLAUDE.local.md` files in subdirectories under your current working directory. Instead of loading them at launch, Claude Code loads each one once Claude reads, writes, or edits another file in that subdirectory. Reading includes viewing the file with a Bash command that [counts as a read](/docs/en/tools-reference#edit-tool-behavior), such as `cat` or `head` on a single file. For files inside a worktree under `.claude/worktrees/`, see [Isolate subagents with worktrees](/docs/en/worktrees#isolate-subagents-with-worktrees).

For example, if your repository is `shop/` and you start Claude Code in `shop/api/`, the files load at two different times:

* **At launch**: Claude Code loads the repository-wide `shop/CLAUDE.md` first, then `shop/api/CLAUDE.md`, then your personal notes in `shop/api/CLAUDE.local.md`.
* **Later**: Claude Code loads `shop/api/tests/CLAUDE.md` once Claude reads, writes, or edits another file in `tests/`.

This diagram shows where each of those files is and when it loads:

![Diagram of nested directories shop, api, and tests. Starting in api loads three files at launch, top directory first. The file in tests loads once Claude reads, writes, or edits a file there.](https://mintcdn.com/claude-code/gL7ZNMqlDOLl_1GR/images/claude-md-load-order.svg?fit=max\&auto=format\&n=gL7ZNMqlDOLl_1GR\&q=85\&s=698853fa3c591719fc431f6c2481a59f)
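
The launch-time order can be sketched as a walk from the top of the tree down to the working directory. The `launch_order` helper is hypothetical, expects an absolute path, and leaves out managed, user, and `.claude/CLAUDE.md` files:

```bash
# Hypothetical helper: print launch-time files, highest directory first.
# Assumption: the argument is an absolute path.
launch_order() {
  local dir=$1 name
  if [ "$dir" = "/" ]; then return 0; fi  # the filesystem root is skipped
  launch_order "$(dirname "$dir")"        # parents are printed first
  for name in CLAUDE.md CLAUDE.local.md; do
    if [ -f "$dir/$name" ]; then echo "$dir/$name"; fi
  done
}

# Rebuild the shop/ layout in a scratch directory.
root=$(mktemp -d)
mkdir -p "$root/shop/api/tests"
touch "$root/shop/CLAUDE.md" "$root/shop/api/CLAUDE.md" \
  "$root/shop/api/CLAUDE.local.md" "$root/shop/api/tests/CLAUDE.md"

launch_order "$root/shop/api"
```

The walk never descends below the starting directory, so `shop/api/tests/CLAUDE.md` isn't in the list.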

If you work in a large monorepo where other teams' CLAUDE.md files get picked up, use [`claudeMdExcludes`](#exclude-specific-claude-md-files) to skip them. For the full layout of root and per-directory CLAUDE.md files and rules, see [Monorepos and large repos](/docs/en/large-codebases#layer-claude-md-files-by-directory).

Block-level HTML comments (`<!-- maintainer notes -->`) in CLAUDE.md files are stripped before the content is injected into Claude's context. Use them to leave notes for human maintainers without spending context tokens on them. Comments inside code blocks are preserved. When Claude opens a CLAUDE.md file directly with the Read tool, the comments remain visible.
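
This sketch writes a file with a hypothetical maintainer note and approximates what reaches Claude's context. The `sed` filter is a stand-in for the real stripping:

```bash
project=$(mktemp -d)

# The comment text is a hypothetical maintainer note.
cat > "$project/CLAUDE.md" <<'EOF'
<!-- Maintainers: review this file after each release. -->
# Testing
- Run `npm test` before committing
EOF

# Approximation: delete lines that consist of one complete HTML comment.
preview=$(sed '/^<!--.*-->$/d' "$project/CLAUDE.md")
printf '%s\n' "$preview"
```

Unlike Claude Code, this filter would also drop a comment line inside a code block.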

#### Load from additional directories

The `--add-dir` flag gives Claude access to additional directories outside your main working directory. By default, CLAUDE.md files from these directories are not loaded.

To also load memory files from additional directories, set the `CLAUDE_CODE_ADDITIONAL_DIRECTORIES_CLAUDE_MD` environment variable:

```bash theme={null}
CLAUDE_CODE_ADDITIONAL_DIRECTORIES_CLAUDE_MD=1 claude --add-dir ../shared-config
```

The inline form sets the variable for that one launch in Bash or Zsh. To keep it on for every session, add it to the `env` block in `~/.claude/settings.json` as shown in [Set environment variables](/docs/en/env-vars#set-environment-variables).
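
A minimal sketch of that `env` block, assuming values are written as strings. It writes to a scratch file so it can't overwrite your real settings:

```bash
# Assumption: a scratch file stands in for ~/.claude/settings.json.
settings="$(mktemp -d)/settings.json"

# Assumption: env values are JSON strings.
cat > "$settings" <<'EOF'
{
  "env": {
    "CLAUDE_CODE_ADDITIONAL_DIRECTORIES_CLAUDE_MD": "1"
  }
}
EOF
```

If your settings file already has content, merge the key into its `env` block instead of replacing the file.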

With the variable set, Claude Code loads the additional directory's `CLAUDE.md`, `.claude/CLAUDE.md`, `CLAUDE.local.md`, and `.claude/rules/*.md` files. It skips rules that set a [`paths` field](#path-specific-rules), and it skips `CLAUDE.local.md` if you exclude `local` from [`--setting-sources`](/docs/en/cli-reference).

### Organize rules with `.claude/rules/`

For larger projects, you can organize instructions into multiple files using the `.claude/rules/` directory. This keeps instructions modular and easier for teams to maintain. Rules can also be [scoped to specific file paths](#path-specific-rules), so they only load into context when Claude works with matching files, reducing noise and saving context space.

> [!NOTE]
>
> Rules load into context every session or when matching files are opened. For task-specific instructions that don't need to be in context all the time, use [skills](/docs/en/skills) instead. Skills load only when you invoke them or when Claude determines they're relevant to your prompt.

#### Set up rules

Place markdown files in your project's `.claude/rules/` directory. Each file should cover one topic, with a descriptive filename like `testing.md` or `api-design.md`. All `.md` files are discovered recursively, so you can organize rules into subdirectories like `frontend/` or `backend/`:

```text theme={null}
your-project/
├── .claude/
│   ├── CLAUDE.md           # Main project instructions
│   └── rules/
│       ├── code-style.md   # Code style guidelines
│       ├── testing.md      # Testing conventions
│       └── security.md     # Security requirements
```

Rules without [`paths` frontmatter](#path-specific-rules) are loaded at launch with the same priority as `.claude/CLAUDE.md`.
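
To see roughly which rules load at launch, you can check each file's frontmatter for a `paths` key. The `rule_kind` helper and rule contents in this sketch are hypothetical, and it doesn't validate the YAML:

```bash
# Hypothetical helper: print "path-scoped" if the frontmatter has a paths key,
# otherwise "launch". Assumption: the frontmatter is valid YAML.
rule_kind() {
  awk 'NR == 1 && $0 != "---" { exit }
       NR > 1 && $0 == "---" { exit }
       /^paths:/ { found = 1 }
       END { print (found ? "path-scoped" : "launch") }' "$1"
}

rules="$(mktemp -d)/.claude/rules"
mkdir -p "$rules/frontend"
echo '# Testing conventions' > "$rules/testing.md"
cat > "$rules/frontend/components.md" <<'EOF'
---
paths:
  - "src/components/*.tsx"
---
# Component rules
EOF

# Search recursively, since rules in subdirectories are discovered too.
find "$rules" -type f -name '*.md' | sort | while IFS= read -r file; do
  printf '%s\t%s\n' "$(rule_kind "$file")" "$file"
done
```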

A subdirectory's `.claude/rules/` files load [on demand](#how-claude-md-files-load), like that subdirectory's CLAUDE.md.

Project rules are skipped if you exclude `project` from [`--setting-sources`](/docs/en/cli-reference). Before v2.1.211, rules that load on demand, including path-scoped rules and rules in nested `.claude/rules/` directories, loaded even when `project` was excluded.

#### Path-specific rules

Rules can be scoped to specific files using YAML frontmatter with the `paths` field. These conditional rules only apply when Claude is working with files matching the specified patterns.

```markdown theme={null}
---
paths:
  - "src/api/**/*.ts"
---

# API Development Rules

- All API endpoints must include input validation
- Use the standard error response format
- Include OpenAPI documentation comments
```

A path-scoped rule loads when Claude uses the Read, Write, or Edit tool on a matching file. It also loads when Claude views a matching file with a Bash command that [counts as a read](/docs/en/tools-reference#edit-tool-behavior), such as `cat` or `head` on a single file.

If Claude changes a matching file with a shell command such as `sed -i`, the path-scoped rule doesn't load. To give Claude the rule's instructions for those changes too, put the instructions in a rule that [loads when a session starts](#set-up-rules).

Each pattern in `paths` is relative to the rule's base directory:

* **Project rules**: the directory that contains the rule's `.claude` folder
* **[User-level rules](#user-level-rules)**: the session's [primary working directory](/docs/en/permissions#working-directories)

To have path-scoped rules load for files in a sibling git worktree, start Claude Code in that worktree or [move the session there with `/cd`](/docs/en/permissions#move-the-session-to-another-directory).

Use glob patterns in the `paths` field to match files by extension, directory, or any combination:

| Pattern | Matches |
| - | - |
| `**/*.ts` | `.ts` files anywhere under the base directory |
| `src/**/*` | All files under the base directory's `src/` |
| `*.md` | `.md` files anywhere under the base directory |
| `/*.md` | `.md` files directly in the base directory, not in subfolders |
| `src/components/*.tsx` | `.tsx` files directly in the base directory's `src/components/`, not in subfolders |
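
The rows in this table line up with how `.gitignore` patterns behave, so `git check-ignore` can serve as a rough way to try a pattern. Treating git as a stand-in is an assumption, not a statement about how Claude Code matches, and the `check` helper and file names are hypothetical:

```bash
# Assumption: gitignore matching approximates the patterns in the table.
repo=$(mktemp -d)
git init -q "$repo"

# Hypothetical helper: test one pattern against one relative path.
check() {
  printf '%s\n' "$1" > "$repo/.gitignore"
  if git -C "$repo" check-ignore -q --no-index "$2"; then
    echo "match"
  else
    echo "no match"
  fi
}

check '*.md' docs/guide.md                                 # match
check '/*.md' docs/guide.md                                # no match
check '/*.md' README.md                                    # match
check 'src/components/*.tsx' src/components/ui/Button.tsx  # no match
```

Git doesn't expand braces in ignore patterns, so this check only suits patterns without them.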

Glob syntax treats `[` as the start of a bracket expression such as `[abc]`. A pattern with a `[` that can't be read as a bracket expression, such as `photos [2024/**`, is invalid: it matches nothing, and the rule's other patterns keep working. To match a literal `[` in a file name, escape it inside single quotes, as in `'photos \[2024/**'`.
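
A minimal sketch of a rule that uses the escaped pattern, with a hypothetical file name and instruction:

```bash
rules="$(mktemp -d)/.claude/rules"
mkdir -p "$rules"

# The quoted delimiter keeps the backslash intact when the shell writes the file.
# photos.md and its instruction are hypothetical.
cat > "$rules/photos.md" <<'EOF'
---
paths:
  - 'photos \[2024/**'
---

- Keep the original image files unmodified
EOF
```

Single quotes matter here because YAML keeps a backslash literal inside them, while `\[` isn't a valid escape in a double-quoted YAML string.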

You can specify multiple patterns and use brace expansion to match multiple extensions in one pattern:

```markdown theme={null}
---
paths:
  - "src/**/*.{ts,tsx}"
  - "lib/**/*.ts"
  - "tests/**/*.test.ts"
---
```

Each brace group multiplies the number of expanded patterns: `src/*.{ts,tsx}` expands to two patterns, and `{a,b}/{c,d}/*.{ts,tsx}` to eight. To keep expansion bounded, a rule's whole `paths` list shares one budget of 1,000 expanded patterns and 4 MiB, and patterns without braces don't count against it.

If expanding a pattern would exceed the budget, Claude Code uses that pattern unexpanded, and its literal braces match no files.
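
The expanded count is the product of the group sizes. This sketch uses Bash's own brace expansion as a stand-in to count patterns, with a hypothetical `count` helper:

```bash
# Hypothetical helper: print how many arguments it received.
# Assumption: Bash expands comma-separated groups the same way.
count() { echo "$#"; }

# The * is quoted so the shell doesn't match it against real files.
two=$(count src/'*'.{ts,tsx})
eight=$(count {a,b}/{c,d}/'*'.{ts,tsx})

# Four groups of six: 6 * 6 * 6 * 6 patterns, over the 1,000 budget.
too_many=$(count {a,b,c,d,e,f}/{a,b,c,d,e,f}/{a,b,c,d,e,f}/{a,b,c,d,e,f})

echo "$two $eight $too_many"  # 2 8 1296
```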

#### Rule frontmatter reference

Configure a rule with YAML [frontmatter](/docs/en/glossary#frontmatter) between `---` markers at the top of the file. `paths` is the only field Claude Code reads from a rule; any other field is ignored without an error. Claude Code removes the frontmatter before loading the rule into context.

| Field | Required | Description |
| :- | :- | :- |
| `paths` | No | Glob patterns that [scope the rule to matching files](#path-specific-rules). Accepts a YAML list or a comma-separated string |

If the YAML between the markers doesn't parse, Claude Code ignores the frontmatter and loads the rule as if it had no `paths`. Run `claude --debug` to see the parse error.
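
This sketch writes the same two patterns in both accepted forms. The file names are hypothetical:

```bash
rules="$(mktemp -d)/.claude/rules"
mkdir -p "$rules"

# YAML list form (hypothetical file name).
cat > "$rules/list-form.md" <<'EOF'
---
paths:
  - "lib/**/*.ts"
  - "tests/**/*.test.ts"
---
EOF

# Comma-separated string form.
cat > "$rules/string-form.md" <<'EOF'
---
paths: "lib/**/*.ts,tests/**/*.test.ts"
---
EOF
```

Quote patterns that begin with `*`, such as `"**/*.ts"`. Unquoted, YAML reads a leading `*` as an alias.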

#### Share rules across projects with symlinks

The `.claude/rules/` directory supports symlinks, so you can maintain a shared set of rules and link them into multiple projects.

Claude Code treats a symlink whose target is outside your working directory like an [external import](#import-additional-files). The linked rules don't load until you approve external imports for the project, and after that only the ones without a [`paths` field](#path-specific-rules) load. To load shared rules without that approval, keep them in [`~/.claude/rules/`](#user-level-rules), where they apply to every project on your machine.

This example links both a shared directory and an individual file:

```bash theme={null}
ln -s ~/shared-claude-rules .claude/rules/shared
ln -s ~/company-standards/security.md .claude/rules/security.md
```

If you point a `.claude/rules/` or `CLAUDE.md` symlink at a network path such as the UNC share `\\server\share` or a path under `/net` or `/Network`, the linked instructions don't load. Claude Code doesn't follow the link, because looking up such a path can contact the host it names. `\\wsl$` paths don't count as network paths.

#### User-level rules

Personal rules in `~/.claude/rules/` apply to every project on your machine. If you set [`CLAUDE_CONFIG_DIR`](/docs/en/env-vars#variables), keep them in the `$CLAUDE_CONFIG_DIR/rules/` folder instead. To keep using your existing rules, make that folder a symlink to `~/.claude/rules`.
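
A minimal sketch of that symlink, assuming a scratch directory in place of your home directory and a hypothetical `claude-work` folder as the config directory:

```bash
# Assumptions: $home stands in for ~, $config_dir for $CLAUDE_CONFIG_DIR.
home=$(mktemp -d)
config_dir="$home/claude-work"
mkdir -p "$home/.claude/rules" "$config_dir"
echo '- Prefer small commits' > "$home/.claude/rules/preferences.md"

# Point the config directory's rules folder at the existing rules.
ln -s "$home/.claude/rules" "$config_dir/rules"

ls "$config_dir/rules/"  # preferences.md
```

Run `ln -s` only when the `rules` folder doesn't exist yet. If it does, `ln` creates the link inside that folder instead.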

Use personal rules for preferences you want in every project:

```text theme={null}
~/.claude/rules/
├── preferences.md    # Your personal coding preferences
└── workflows.md      # Your preferred workflows
```

Claude Code loads user-level rules before project rules, so a project rule appears later in Claude's context than a user rule. Neither set overrides the other: if a user rule and a project rule conflict, Claude may follow either one, so keep the two consistent.

### Manage CLAUDE.md for large teams

For organizations deploying Claude Code across teams, you can centralize instructions and control which CLAUDE.md files are loaded.

#### Deploy organization-wide CLAUDE.md

Organizations can deploy a centrally managed CLAUDE.md that applies to all users on a machine. Developers can [exclude other CLAUDE.md files](#exclude-specific-claude-md-files) with the `claudeMdExcludes` setting, but not this one. If a developer starts a session with CLAUDE.md loading turned off altogether, that session doesn't load the managed content either. Use the file for guidance, and enforce rules with [managed settings](/docs/en/managed-settings) such as `permissions.deny`.

**1. Create the file at the managed policy location**

* macOS: `/Library/Application Support/ClaudeCode/CLAUDE.md`
* Linux and WSL: `/etc/claude-code/CLAUDE.md`
* Windows: `C:\Program Files\ClaudeCode\CLAUDE.md`

**2. Deploy with your configuration management system**

Use MDM, Group Policy, Ansible, or similar tools to distribute the file across developer machines.
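
On macOS and Linux, the two steps can be sketched as a short script. The `managed_dir` helper and the file content are hypothetical, and the script installs under a scratch prefix so it runs without elevated privileges:

```bash
# Hypothetical helper: map `uname -s` output to the managed policy folder.
managed_dir() {
  case $1 in
    Darwin) echo '/Library/Application Support/ClaudeCode' ;;
    Linux) echo '/etc/claude-code' ;;  # also covers WSL
    *) return 1 ;;
  esac
}

# Assumption: a scratch prefix stands in for the filesystem root.
stage=$(mktemp -d)
echo '- Follow the company coding standards' > "$stage/source.md"

dest="$stage$(managed_dir "$(uname -s)")"
mkdir -p "$dest"
install -m 644 "$stage/source.md" "$dest/CLAUDE.md"  # readable by all users
```

A real deployment would drop the prefix and run with administrator rights.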

Instead of deploying a separate file, you can put the managed CLAUDE.md content directly in `managed-settings.json` under the `claudeMd` key.

**Scope**: all users on the machine, in any repository. For repository-specific guidance, commit a project CLAUDE.md instead.

**Precedence**: same as a managed CLAUDE.md file. Loads before user and project CLAUDE.md.

**Where it's honored**: managed and policy settings only. Setting `claudeMd` in user, project, or local settings has no effect.

The example below adds behavioral instructions directly in a managed settings file:

```json theme={null}
{
  "claudeMd": "Always run `make lint` before committing.\nNever push directly to main."
}
```

A managed CLAUDE.md and [managed settings](/docs/en/managed-settings) serve different purposes. Use settings for technical enforcement and CLAUDE.md for behavioral guidance:

| Concern | Configure in |
| :- | :- |
| Block specific tools, commands, or file paths | Managed settings: `permissions.deny` |
| Enforce sandbox isolation | Managed settings: `sandbox.enabled` |
| Environment variables and API provider routing | Managed settings: `env` |
| Login method and organization restrictions | Managed settings: `forceLoginMethod`, `forceLoginOrgUUID` |
| Code style and quality guidelines | Managed CLAUDE.md |
| Data handling and compliance reminders | Managed CLAUDE.md |
| Behavioral instructions for Claude | Managed CLAUDE.md |

Settings rules are enforced by the client regardless of what Claude decides to do. CLAUDE.md instructions shape Claude's behavior but are not a hard enforcement layer.
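
As a sketch, one managed settings file can pair the two: a deny rule for enforcement and `claudeMd` for guidance. The `Read(./.env)` rule and the instruction text are assumptions for illustration, so check the rule syntax against the permissions reference:

```bash
# Assumption: a scratch file stands in for managed-settings.json.
managed="$(mktemp -d)/managed-settings.json"

# permissions.deny is enforced by the client; claudeMd is guidance only.
# The deny rule and the instruction text are hypothetical examples.
cat > "$managed" <<'EOF'
{
  "permissions": {
    "deny": ["Read(./.env)"]
  },
  "claudeMd": "Never paste secrets into code or commit messages."
}
EOF
```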

#### Exclude specific CLAUDE.md files

In large monorepos, ancestor CLAUDE.md files may contain instructions that aren't relevant to your work. The `claudeMdExcludes` setting lets you skip specific files by path or glob pattern. You can't exclude a [managed CLAUDE.md file](#deploy-organization-wide-claude-md) with `claudeMdExcludes`.

This example excludes a monorepo's top-level CLAUDE.md and another team's rules directory. Add it to `.claude/settings.local.json` so the exclusion stays local to your machine:

```json theme={null}
{
  "claudeMdExcludes": [
    "**/monorepo/CLAUDE.md",
    "/home/user/monorepo/other-team/.claude/rules/**"
  ]
}
```

Patterns are matched against absolute file paths using glob syntax. You can configure `claudeMdExcludes` at any [settings layer](/docs/en/settings#where-settings-live): user, project, local, or managed policy. Arrays merge across layers.

To exclude a rules file you reach through a [symlink](#share-rules-across-projects-with-symlinks), write the pattern against either the file's path under `.claude/rules/` or its link target. This works whether the file or its directory is the link, and a pattern that matches either path excludes the file. Before v2.1.239, only a pattern that matched the link target excluded the file.
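
This sketch finds both candidate paths for a linked rule file. It builds a hypothetical layout in a scratch directory and assumes the link was created with an absolute target:

```bash
# Hypothetical layout: a project rule linked to a shared standards file.
root=$(mktemp -d)
mkdir -p "$root/company-standards" "$root/project/.claude/rules"
echo '# Security requirements' > "$root/company-standards/security.md"

link_path="$root/project/.claude/rules/security.md"
ln -s "$root/company-standards/security.md" "$link_path"

# Assumption: the link stores an absolute path, so readlink prints one.
target_path=$(readlink "$link_path")

printf 'link:   %s\ntarget: %s\n' "$link_path" "$target_path"
```

If teammates still run versions before v2.1.239, the target path is the one that works for everyone.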

## AGENTS.md

Claude Code can read [`AGENTS.md`](/docs/en/glossary#agents-md) as your project instructions, so a repository already set up for other coding agents works without adding a `CLAUDE.md`, an import, or a setting. This table shows what Claude reads by default for each combination of instruction files in your repository:

| Your repository has | Claude reads |
| :- | :- |
| An `AGENTS.md`, and no `CLAUDE.md` or `CLAUDE.local.md` in your working directory or above it | Your `AGENTS.md` |
| An `AGENTS.md` and a `CLAUDE.md` or `CLAUDE.local.md` in your working directory or above it | Your `CLAUDE.md` files only |
| A `CLAUDE.md` that already [imports `AGENTS.md`](#share-one-file-with-other-coding-tools) | Your `CLAUDE.md`, with `AGENTS.md` included through the import |

To change the default, for example to have Claude always read both files, read only `CLAUDE.md`, or read only your organization's managed instructions, [change the **Project instructions** setting](#choose-which-instruction-files-load).

> [!NOTE]
>
> Reading `AGENTS.md` directly requires Claude Code v2.1.277 or later. In some sessions Claude [can't read `AGENTS.md`](#when-agents-md-support-is-unavailable), so [import it from a `CLAUDE.md`](#share-one-file-with-other-coding-tools) there instead.

### When Claude Code reads AGENTS.md

By default, Claude reads `AGENTS.md` only when you have no `CLAUDE.md` in your working directory or above it. Here's which of your files count for that check:

* **Count, so Claude reads them instead of `AGENTS.md`**: a `CLAUDE.md`, `.claude/CLAUDE.md`, or `CLAUDE.local.md` in your working directory or a directory above it
* **Don't count, and keep loading alongside `AGENTS.md`**: your `~/.claude/CLAUDE.md`, your organization's managed `CLAUDE.md`, and `.claude/rules/` files

When you have none of the files that count, here's what Claude reads:

* **At session start**: every `AGENTS.md` and `.claude/AGENTS.md` in your working directory and the directories above it
* **As Claude works in subdirectories**: a subdirectory's `AGENTS.md`, when Claude opens a file there with the Read tool and that subdirectory has none of the three `CLAUDE.md` files of its own
* **Inside each `AGENTS.md`**: [`@path` imports](#import-additional-files) are expanded, [`claudeMdExcludes`](#exclude-specific-claude-md-files) patterns apply, and subagents that [start without project instructions](/docs/en/sub-agents#what-loads-at-startup) start without these files too
* **Not read**: `AGENTS.local.md`, `AGENTS.override.md`, or anything under a `.agents/` directory
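
The default check at session start can be sketched as a walk up the directory tree. The `default_instructions` helper is hypothetical, expects an absolute path, and assumes the filesystem root is skipped as it is for `CLAUDE.md`:

```bash
# Hypothetical helper: print which kind of project instructions load by default.
# Assumptions: absolute path argument, filesystem root skipped.
default_instructions() {
  local dir=$1 found=none
  while [ "$dir" != "/" ]; do
    if [ -f "$dir/CLAUDE.md" ] || [ -f "$dir/CLAUDE.local.md" ]; then
      echo CLAUDE.md
      return 0
    fi
    # ~/.claude/CLAUDE.md is the user file, so it doesn't count.
    if [ "$dir" != "${HOME:-}" ] && [ -f "$dir/.claude/CLAUDE.md" ]; then
      echo CLAUDE.md
      return 0
    fi
    if [ -f "$dir/AGENTS.md" ] || [ -f "$dir/.claude/AGENTS.md" ]; then
      found=AGENTS.md
    fi
    dir=$(dirname "$dir")
  done
  echo "$found"
}

repo=$(mktemp -d)
mkdir -p "$repo/api"
touch "$repo/AGENTS.md"
before=$(default_instructions "$repo/api")

# A CLAUDE.local.md counts, so adding one changes the result.
touch "$repo/CLAUDE.local.md"
after=$(default_instructions "$repo/api")

echo "$before -> $after"
```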

> [!NOTE]
>
> Because `CLAUDE.local.md` counts, adding one to keep your own uncommitted instructions in a project that relies on `AGENTS.md` stops Claude from reading `AGENTS.md` for you. To keep your `CLAUDE.local.md` and still have Claude read `AGENTS.md`, set **Project instructions** to [`claude-md-and-agents-md`](#choose-which-instruction-files-load).

### Choose which instruction files load

To change which files Claude reads, type `/config` in a terminal session to open the settings panel, then set **Project instructions** to one of these values:

| Value | What Claude reads |
| :- | :- |
| `claude-md-or-agents-md` | Your `CLAUDE.md` files, or your `AGENTS.md` files when you have no `CLAUDE.md` or `CLAUDE.local.md` in your working directory or above it. This is the default |
| `claude-md-and-agents-md` | Your `CLAUDE.md` and `AGENTS.md` files together, each directory's `CLAUDE.md` files first and its `AGENTS.md` after them. Claude Code skips an `AGENTS.md` it has already loaded, so one that your `CLAUDE.md` imports or symlinks to isn't read twice |
| `claude-md` | Your `CLAUDE.md` files only |
| `managed-only` | Only the managed `CLAUDE.md` and [auto memory](#auto-memory) at launch. Your project, local, and user `CLAUDE.md` files, your `.claude/rules/` files, and every `AGENTS.md` are excluded. A subdirectory's `CLAUDE.md` and `.claude/rules/` files, and [path-scoped rules](#path-specific-rules), still load on demand |

You can also set the value in a settings file instead of `/config`. Add it to [`pluginConfigs`](/docs/en/settings-reference#pluginconfigs) under `cc-plugin-agents-md@builtin`, the ID of the built-in plugin that reads `AGENTS.md`. Claude Code reads the entry from `~/.claude/settings.json`, a `--settings` file, or [managed settings](/docs/en/managed-settings), and ignores it in project and local settings files. This example has Claude read both files:

```json settings.json theme={null}
{
  "pluginConfigs": {
    "cc-plugin-agents-md@builtin": {
      "options": { "instructionFiles": "claude-md-and-agents-md" }
    }
  }
}
```

Before v2.1.285, the plugin's ID was `agents-md@builtin`, and Claude Code ignored an entry under `cc-plugin-agents-md@builtin`. If earlier versions also read your settings file, use `agents-md@builtin` there. Claude Code v2.1.285 and later reads an entry under either ID.
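
A minimal sketch of a settings entry under the older ID, assuming the `options` shape is the same for both IDs. It writes to a scratch file instead of your real settings:

```bash
# Assumption: a scratch file stands in for ~/.claude/settings.json.
settings="$(mktemp -d)/settings.json"

# Assumption: the older ID takes the same options as the newer one.
cat > "$settings" <<'EOF'
{
  "pluginConfigs": {
    "agents-md@builtin": {
      "options": { "instructionFiles": "claude-md-and-agents-md" }
    }
  }
}
EOF
```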

Your change applies from the next message you send and in every new session.

### When AGENTS.md support is unavailable

Claude reads `CLAUDE.md` files only, and **Project instructions** doesn't appear in the `/config` settings panel, when any of these apply:

* You're on a Claude Code version before v2.1.277
* You used `/plugin` to disable the built-in plugin that reads `AGENTS.md`
* It's your [first session after you upgrade](/docs/en/env-vars#first-session-after-an-install-or-upgrade) from v2.1.276 or earlier. This happens only in some cases, and Claude reads `AGENTS.md` from your next session on

Before v2.1.281, some sessions, such as those on Amazon Bedrock or with telemetry disabled, read `CLAUDE.md` files only. On those versions, update Claude Code. To give Claude your `AGENTS.md` in any of these sessions, [import it from a `CLAUDE.md`](#share-one-file-with-other-coding-tools).
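
The version cutoffs can be checked with a small sketch like this one. It assumes your `sort` supports `-V`, as GNU `sort` does, and both function names are hypothetical. It looks only at the version number, so it can't tell whether the plugin is disabled:

```bash theme={null}
# Hypothetical helper: succeeds when version $1 is at or above version $2.
# Assumption: sort supports -V (version-number ordering).
version_at_least() {
  [ "$(printf '%s\n%s\n' "$1" "$2" | sort -V | head -n 1)" = "$2" ]
}

# Hypothetical helper: maps a version number to the cutoffs on this page.
agents_md_support() {
  if version_at_least "$1" 2.1.281; then
    echo "supported"
  elif version_at_least "$1" 2.1.277; then
    echo "supported in some sessions"
  else
    echo "unsupported"
  fi
}
```

Assuming `claude --version` prints the version number first, you can run `agents_md_support "$(claude --version | cut -d ' ' -f 1)"`.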

### Where AGENTS.md differs from CLAUDE.md

An `AGENTS.md` that Claude reads through the **Project instructions** setting differs from a `CLAUDE.md` in these places:

| | `CLAUDE.md` | `AGENTS.md` read through the setting |
| :- | :- | :- |
| Directories you add with `--add-dir` while [`CLAUDE_CODE_ADDITIONAL_DIRECTORIES_CLAUDE_MD`](#load-from-additional-directories) is set | Their `CLAUDE.md` loads | Their `AGENTS.md` doesn't load |
| An `@path` import of a file outside your working directory | Claude Code asks you to approve [external imports](#import-additional-files) when an interactive terminal session starts | Loads only if you already approved external imports for this project, with no prompt |

### Remove an earlier AGENTS.md workaround

If you set up a workaround to load `AGENTS.md` before Claude Code read it on its own, here's what to do with each common setup:

* **A `CLAUDE.md` containing `@AGENTS.md`**: you can leave it. Remove the `CLAUDE.md` if it contains nothing else, or keep it if some of your sessions [can't load `AGENTS.md` directly](#when-agents-md-support-is-unavailable).
* **A `CLAUDE.md` that tells Claude in words to read `AGENTS.md`**: Claude sees `AGENTS.md` only if it decides to open the file. Delete the `CLAUDE.md` so Claude reads `AGENTS.md` directly, or replace the sentence with an `@AGENTS.md` import.
* **A `CLAUDE.md` symlinked to `AGENTS.md`**: leave the symlink or delete it. Either way, Claude reads the content once.
* **A `SessionStart` hook that prints `AGENTS.md`**: remove it. Once Claude reads `AGENTS.md` directly, the hook adds a second copy to the context.
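
If you aren't sure which setup a repository uses, a rough check like this hypothetical `classify_workaround` function can narrow it down. It's a text match, not a parser, and it assumes any hook is defined in the project's `.claude/settings.json`:

```bash theme={null}
# Hypothetical helper: guesses which AGENTS.md workaround directory $1 uses.
classify_workaround() {
  file="$1/CLAUDE.md"
  if [ -L "$file" ] && [ "$(readlink "$file")" = "AGENTS.md" ]; then
    echo "symlink"
  elif [ ! -f "$file" ]; then
    echo "no CLAUDE.md"
  elif grep -q '@AGENTS\.md' "$file"; then
    echo "import"
  elif grep -q 'AGENTS\.md' "$file"; then
    echo "mention in words"
  else
    echo "no reference to AGENTS.md"
  fi

  # Assumption: a hook, if any, lives in the project's .claude/settings.json.
  settings="$1/.claude/settings.json"
  if grep -qs 'SessionStart' "$settings" && grep -qs 'AGENTS\.md' "$settings"; then
    echo "possible SessionStart hook"
  fi
}
```

Run `classify_workaround .` from the repository root.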

### Share one file with other coding tools

When Claude isn't reading your `AGENTS.md` directly, you can still keep it as the one file every tool shares by putting an `@AGENTS.md` import in a `CLAUDE.md` next to it. Do this when your project also has a `CLAUDE.md`, when you've set **Project instructions** to `claude-md`, or in sessions that [can't load `AGENTS.md`](#when-agents-md-support-is-unavailable).

Add any Claude-specific instructions below the import:

```markdown CLAUDE.md theme={null}
@AGENTS.md

## Claude Code

Use plan mode for changes under `src/billing/`.
```

If you don't need Claude-specific content, a symlink also works:

```bash theme={null}
ln -s AGENTS.md CLAUDE.md
```

The command prints no output on success. Before you choose the symlink over the import, check these constraints:

* **Editing**: Claude reads `CLAUDE.md` through the link, but the Edit and Write tools [refuse to write through a symlink](/docs/en/errors#refusing-after-a-symlink-changed), and the refusal directs Claude to edit the link's target, `AGENTS.md`, instead
* **Windows**: if you or anyone who clones the repository works on Windows, use the `@AGENTS.md` import instead. Creating a symlink there needs Administrator privileges or Developer Mode. Unless `core.symlinks` is enabled, Git also checks out a committed symlink as a plain text file, which leaves that clone with a one-line `CLAUDE.md` in place of your instructions
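
To spot a clone where the symlink became a plain file, you could use a check along these lines. The `check_claude_link` name is hypothetical, and it assumes the link target is the relative path `AGENTS.md`:

```bash theme={null}
# Hypothetical helper: reports whether file $1 is still a symlink.
# Assumption: the link was created with the relative target AGENTS.md.
check_claude_link() {
  if [ -L "$1" ]; then
    echo "symlink"
  elif [ -f "$1" ] && [ "$(cat "$1")" = "AGENTS.md" ]; then
    # Git wrote the link target as the file's only content.
    echo "plain-text checkout"
  else
    echo "not a symlink"
  fi
}
```

If `check_claude_link CLAUDE.md` reports a plain-text checkout, `git config --get core.symlinks` shows the setting for that clone.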

With either approach, run `/context all` in your next session and confirm `CLAUDE.md` appears under **Memory files**.

### Migrate instructions from other tools

Running [`/init`](/docs/en/commands#all-commands) reads other tools' instruction files and incorporates the relevant parts into the generated `CLAUDE.md`:

* Cursor rules in `.cursor/rules/` or `.cursorrules`
* Copilot rules in `.github/copilot-instructions.md`
* With `CLAUDE_CODE_NEW_INIT=1` set: `AGENTS.md`, `.devin/rules/`, `.windsurf/rules/` or `.windsurfrules`, and `.clinerules`
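
To preview which of these files exist before you run `/init`, you could list them with a sketch like this. The `list_init_sources` name is hypothetical, and the function assumes the paths are relative to the repository root:

```bash theme={null}
# Hypothetical helper: prints the instruction files listed above that exist in directory $1.
# Assumption: every path is relative to the repository root.
list_init_sources() {
  dir=$1
  set -- .cursor/rules .cursorrules .github/copilot-instructions.md
  # These extra sources apply only when CLAUDE_CODE_NEW_INIT=1.
  if [ "${CLAUDE_CODE_NEW_INIT:-}" = "1" ]; then
    set -- "$@" AGENTS.md .devin/rules .windsurf/rules .windsurfrules .clinerules
  fi
  for candidate in "$@"; do
    if [ -e "$dir/$candidate" ]; then
      echo "$candidate"
    fi
  done
}
```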

You can also run [`/import`](/docs/en/commands) to bring a supported coding agent's configuration into Claude Code. The command appends a one-time copy of instruction files such as `AGENTS.md` to the matching `CLAUDE.md` and carries over MCP servers, commands, subagents, and skills.

## Auto memory

Auto memory lets Claude accumulate knowledge across sessions without you writing anything. As it works, Claude saves four kinds of notes for itself and records the kind in the `type` field of each memory file's frontmatter:

* `user`: your role, expertise, and working preferences
* `feedback`: corrections you give Claude and approaches you confirm
* `project`: ongoing work, deadlines, and decisions that Claude can't derive from the code or git history
* `reference`: where to find information outside the project, such as an issue tracker or dashboard

Claude skips anything it can derive from the codebase, such as architecture, file paths, or debugging fixes. It also skips anything your CLAUDE.md files already say.

Claude doesn't save something every session. It decides what's worth remembering based on whether the information would be useful in a future conversation.

### Enable or disable auto memory

Auto memory is on by default in local sessions. Sessions in a [self-hosted environment](/docs/en/self-hosted-environments-configuration#how-each-session’s-config-is-assembled) run with auto memory off by default, except for [Claude Tag](https://claude.com/docs/claude-tag/overview) sessions.

To turn auto memory on or off, run `/memory` in a session and use the auto memory toggle, which saves `autoMemoryEnabled` to your user settings at `~/.claude/settings.json`.

In these sessions, the toggle can turn auto memory off but can't turn it back on:

* A [background session](/docs/en/agent-view)
* A session that another Claude Code session started, such as when Claude runs `claude` through its Bash tool

While auto memory is off there, the toggle reads `off · can't be turned on here; use a session started outside Claude Code`. To turn auto memory back on, run `claude` directly in your terminal and use the `/memory` toggle in that session.

To turn auto memory off for a single project's local sessions, set `autoMemoryEnabled` to `false` in the project settings file [your sessions load](/docs/en/settings#where-claude-code-keeps-the-local-file-in-a-git-repository):

```json theme={null}
{
  "autoMemoryEnabled": false
}
```

To disable auto memory in local sessions via environment variable, set `CLAUDE_CODE_DISABLE_AUTO_MEMORY=1`.
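
For example, a small wrapper can set the variable for one launch without changing any settings file. The `claude_no_memory` name is hypothetical:

```bash theme={null}
# Hypothetical wrapper: the variable applies only to this claude process,
# so other sessions keep their own auto memory setting.
claude_no_memory() {
  env CLAUDE_CODE_DISABLE_AUTO_MEMORY=1 claude "$@"
}
```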

### Storage location

Claude Code stores local auto memory at `~/.claude/projects/<project>/memory/`. It derives the `<project>` path from the git repository, so all worktrees and subdirectories of the same repository share one auto memory directory. Outside a git repository, it uses the project root instead.

If you set [`CLAUDE_CODE_PROJECT_DIR_NAME`](/docs/en/sessions#name-the-project-directory-yourself) together with `CLAUDE_CONFIG_DIR`, Claude Code instead uses that name as the `<project>` directory under `<config dir>/projects/`, whichever repository you launch it in. Projects launched with that config directory then share one auto memory directory. Requires Claude Code v2.1.234 or later.
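
This sketch shows how the two variables combine into a memory path. The values `~/.claude-work` and `shared-notes` are hypothetical, and it assumes the `memory/` subdirectory keeps the same name as in the default layout:

```bash theme={null}
# Hypothetical config directory and project name.
export CLAUDE_CONFIG_DIR="$HOME/.claude-work"
export CLAUDE_CODE_PROJECT_DIR_NAME="shared-notes"

# Assumption: <config dir>/projects/<project>/memory, matching the default layout.
memory_dir="$CLAUDE_CONFIG_DIR/projects/$CLAUDE_CODE_PROJECT_DIR_NAME/memory"
echo "$memory_dir"
```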

To store auto memory in a different location, set `autoMemoryDirectory` in your `settings.json`. Claude Code reads the setting from any [settings scope](/docs/en/settings#settings-precedence): user, project, local, policy, or `--settings`.

```json theme={null}
{
  "autoMemoryDirectory": "~/my-custom-memory-dir"
}
```

The value must be an absolute path or start with `~/`.
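
If a script generates your settings, it could check the value against this rule first. The `is_valid_memory_dir` name is hypothetical, and the sketch assumes POSIX-style paths, so it doesn't recognize Windows drive paths:

```bash theme={null}
# Hypothetical helper: succeeds when $1 is an absolute path or starts with ~/.
# Assumption: POSIX-style paths only.
is_valid_memory_dir() {
  case $1 in
    /* | '~/'*) return 0 ;; # The tilde is quoted so it matches literally.
    *) return 1 ;;
  esac
}
```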

When you set `autoMemoryDirectory` in a project's `.claude/settings.json` or `.claude/settings.local.json`, Claude Code honors it under the same [workspace trust rule as hooks in settings files](/docs/en/permissions#what-runs-before-you-trust-a-folder). While the [`permissions.blockReadsOutsideWorkingDirectories`](/docs/en/settings-reference#permissions-blockreadsoutsideworkingdirectories) setting is on, Claude Code doesn't load auto memory from a directory that a [repository-supplied settings file](/docs/en/permissions#when-your-local-settings-file-needs-trust) chooses, wherever that directory sits.

The memory directory contains a `MEMORY.md` index and one topic file per memory:

```text theme={null}
~/.claude/projects/<project>/memory/
├── MEMORY.md           # Index, one line per memory, loaded at session start
├── user_role.md        # One memory
├── feedback_testing.md # One memory
└── ...                 # Any other topic files Claude creates
```

Claude reads and writes files in this directory throughout your session, using `MEMORY.md` as an index to keep track of what's stored where.

Claude Code deletes old session transcripts after the [`cleanupPeriodDays`](/docs/en/settings-reference#cleanupperioddays) retention period, but excludes the memory files in the memory directory from that [retention sweep](/docs/en/claude-directory#cleaned-up-automatically). `MEMORY.md` and topic files stay until you or Claude edits or deletes them.

### How it works

While auto memory is on, Claude Code loads `MEMORY.md` at session start, up to the first 200 lines or 25KB, whichever limit comes first. Claude keeps `MEMORY.md` concise by moving detailed notes into separate topic files.

After Claude writes to `MEMORY.md`, Claude Code measures the file against the 200-line and 25KB read limits. If the file is over a limit, the write still succeeds, but Claude Code returns an [error telling Claude to rewrite the index](/docs/en/errors#memory-index-is-over-its-read-limit).
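
You can approximate the same check yourself. This sketch measures the raw file, while Claude Code excludes YAML frontmatter and block-level HTML comments from its measurement, and both function names are hypothetical:

```bash theme={null}
# Hypothetical helper: compares index file $1 with the 200-line read limit
# and prints its size in bytes to compare with the 25KB limit.
check_memory_index() {
  line_count=$(( $(wc -l < "$1") ))
  byte_count=$(( $(wc -c < "$1") ))
  if [ "$line_count" -gt 200 ]; then
    echo "over line limit: $line_count lines, $byte_count bytes"
  else
    echo "within line limit: $line_count lines, $byte_count bytes"
  fi
}

# Hypothetical helper: prints the first 200 lines. Less loads at session start if they exceed 25KB.
preview_loaded_index() {
  head -n 200 "$1"
}
```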

> [!NOTE]
>
> This limit applies only to `MEMORY.md`. Claude Code skips a CLAUDE.md file over 4 MiB. Path-scoped rules and CLAUDE.md files in subdirectories have [a smaller per-file limit of their own](#claude-ignores-the-end-of-my-subdirectory-claude-md).

When you see messages like "Saved 2 memories" or "Recalled 2 memories", Claude is updating or reading its auto memory.

When Claude writes a memory file that begins with YAML frontmatter, Claude Code records the write time in a `modified` frontmatter field as an ISO 8601 timestamp. The timestamp shows how current the fact is, both to you and to Claude when it reads the memory back.
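
To find stale memories, you could sort topic files by that timestamp. The `list_memories` name is hypothetical. The sketch assumes `type` and `modified` each appear on their own `key: value` line and that all timestamps use the same time zone format:

```bash theme={null}
# Hypothetical helper: lists topic files in memory directory $1, oldest first.
# Assumption: "modified" and "type" are single-line "key: value" fields.
list_memories() {
  for file in "$1"/*.md; do
    [ -f "$file" ] || continue
    name=$(basename "$file")
    if [ "$name" = "MEMORY.md" ]; then continue; fi # Skip the index.
    modified=$(sed -n 's/^ *modified: *//p' "$file" | head -n 1)
    kind=$(sed -n 's/^ *type: *//p' "$file" | head -n 1)
    # A missing field prints as "-", so files without a timestamp sort first.
    printf '%s\t%s\t%s\n' "${modified:--}" "${kind:--}" "$name"
  done | LC_ALL=C sort
}
```

ISO 8601 timestamps in the same format sort chronologically as plain text, so no date parsing is needed.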

### Audit and edit your memory

Auto memory files on your machine are plain markdown you can edit or delete at any time. Run [`/memory`](#view-and-edit-with-%2Fmemory) to browse and open memory files from within a session. If `/memory` lists **View memories**, select that option to see or delete saved memories.

## View and edit with `/memory`

The `/memory` command lists your CLAUDE.md, CLAUDE.local.md, and other memory file locations across user and project scopes. The list includes user and project CLAUDE.md entries for files that don't exist yet. Select any file to open it in your editor. Selecting one that doesn't exist yet creates it first. You can also toggle auto memory on or off and open what Claude saved.

GUI editors such as VS Code open the file in a separate window, and you can keep using the session while it's open. Terminal editors such as Vim take over the terminal until you exit.

When you ask Claude to remember something, like "always use pnpm, not npm" or "remember that the API tests require a local Redis instance," Claude saves it to auto memory. To add instructions to CLAUDE.md instead, ask Claude directly, like "add this to CLAUDE.md," or edit the file yourself via `/memory`.

## Troubleshoot memory issues

These are the most common issues with CLAUDE.md and auto memory, along with steps to debug them.

### Claude isn't following my CLAUDE.md

CLAUDE.md content is delivered as a user message after the system prompt, not as part of the system prompt itself. Claude reads it and tries to follow it, but there's no guarantee of strict compliance, especially for vague or conflicting instructions.

These steps can help when Claude isn't following an instruction:

* Run `/context all` and confirm that the list under **Memory files** includes every CLAUDE.md and CLAUDE.local.md file that should load at launch. If one is missing there, Claude can't see it. Use `/memory` to open and edit the files.
* If an `Instruction file not loaded` notice appears, see [what it means and what to do about it](/docs/en/errors#instruction-file-not-loaded).
* A `CLAUDE.md` in a subdirectory of your working directory doesn't appear under **Memory files**, because it loads on demand rather than at launch. When it loads, a `Loaded` line with its path appears in the terminal. To test a new one, create it from your shell rather than asking Claude to write it, then ask Claude to read a file in that subdirectory.
* Check that the relevant CLAUDE.md is in a location that gets loaded for your session (see [Choose where to put CLAUDE.md files](#choose-where-to-put-claude-md-files)).
* If you set [`CLAUDE_CONFIG_DIR`](/docs/en/env-vars#variables), instruction files in `~/.claude` can stop loading in v2.1.347 or later. To keep your existing `CLAUDE.md` file loading, add `@~/.claude/CLAUDE.md` to `$CLAUDE_CONFIG_DIR/CLAUDE.md`.
* Make instructions more specific. "Use 2-space indentation" works better than "format code nicely."
* Look for conflicting instructions across CLAUDE.md files. If two files give different guidance for the same behavior, Claude may pick one arbitrarily.
* Check whether your instruction competes with guidance Claude Code adds on its own. If your CLAUDE.md sets commit or pull request rules, turn off the built-in ones with [`includeGitInstructions`](/docs/en/settings-reference#includegitinstructions) or change the attribution text with [`attribution`](/docs/en/settings-reference#attribution).
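
For the `CLAUDE_CONFIG_DIR` case, this sketch adds the import line only if it isn't already there, so it's safe to run more than once. The `add_user_import` name is hypothetical:

```bash theme={null}
# Hypothetical helper: imports ~/.claude/CLAUDE.md from config directory $1.
add_user_import() {
  target="$1/CLAUDE.md"
  import_line='@~/.claude/CLAUDE.md'
  mkdir -p "$1"
  # -x matches the whole line, -F matches literally, -s hides a missing-file error.
  if ! grep -qsxF "$import_line" "$target"; then
    # The leading newline covers files that don't end with one.
    printf '\n%s\n' "$import_line" >> "$target"
  fi
}
```

Run `add_user_import "$CLAUDE_CONFIG_DIR"`, then start a new session.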

If the instruction must run at a specific point, such as before every commit or after each file edit, write it as a [hook](/docs/en/hooks-guide) instead. Hooks run shell commands at fixed lifecycle events and apply regardless of what Claude decides to do.

For instructions you want at the system prompt level, use [`--append-system-prompt`](/docs/en/cli-reference#system-prompt-flags). You pass it at launch, so it's better suited to scripts and automation than interactive use. For how it behaves when you resume a conversation, see [System prompt flags in resumed conversations](/docs/en/cli-reference#system-prompt-flags-in-resumed-conversations).
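
For example, a script could wrap the flag so every non-interactive run carries the same instruction. The `ask_with_rules` name and the instruction text are hypothetical:

```bash theme={null}
# Hypothetical wrapper: appends one instruction to the system prompt.
# -p runs the prompt in $1 non-interactively and prints the response.
ask_with_rules() {
  claude --append-system-prompt "Use 2-space indentation." -p "$1"
}
```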

> [!TIP]
>
> Use the [`InstructionsLoaded` hook](/docs/en/hooks#instructionsloaded) to log which `CLAUDE.md` and rules files are loaded, when they load, and why. This is useful for debugging path-specific rules or lazy-loaded files in subdirectories.
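
A minimal logging script for that hook might look like this. It assumes the hook receives its event as JSON on standard input and stores the payload without parsing it. The script path, log path, and `INSTRUCTIONS_LOG` variable are hypothetical:

```bash theme={null}
# Hypothetical script location.
mkdir -p .claude/hooks
cat > .claude/hooks/log-instructions.sh <<'EOF'
#!/bin/sh
# Hypothetical log path; override it with INSTRUCTIONS_LOG.
log="${INSTRUCTIONS_LOG:-$HOME/.claude/instructions-loaded.log}"
mkdir -p "$(dirname "$log")"
# Assumption: the event arrives as JSON on stdin. Append it as-is.
cat >> "$log"
# Add a newline so consecutive events don't run together.
echo >> "$log"
EOF
chmod +x .claude/hooks/log-instructions.sh
```

Register the script as the command for the `InstructionsLoaded` event in your settings, then read the log after a session.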

### My AGENTS.md isn't loading

If your repository has an `AGENTS.md` and Claude doesn't seem to know what it says, the usual cause is a `CLAUDE.md` somewhere on the project path. By default Claude reads `AGENTS.md` only when you have no `CLAUDE.md` or `CLAUDE.local.md` in your working directory or above it. Check these in order:

1. Look for a `CLAUDE.md`, `.claude/CLAUDE.md`, or `CLAUDE.local.md` in your working directory or a directory above it, other than your `~/.claude/CLAUDE.md`. If you find one, Claude reads it instead of `AGENTS.md` unless you set **Project instructions** to `claude-md-and-agents-md`.
2. Run `claude --version` and confirm v2.1.277 or later. Before v2.1.281, some sessions, such as those on Amazon Bedrock or with telemetry disabled, [couldn't load `AGENTS.md`](#when-agents-md-support-is-unavailable) either, so on those versions update to v2.1.281 or later.
3. Type `/config` in a terminal session to open the settings panel and confirm **Project instructions** isn't set to `claude-md` or `managed-only`. If you don't see the setting there at all, your session is one that [can't load `AGENTS.md`](#when-agents-md-support-is-unavailable).
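
The first step can be scripted by walking up from your working directory. The `find_blocking_files` name is hypothetical, and the sketch assumes your user file is at the default `~/.claude/CLAUDE.md`:

```bash theme={null}
# Hypothetical helper: prints files at or above directory $1 that Claude
# reads instead of AGENTS.md under the default setting.
find_blocking_files() {
  dir=$(cd "$1" && pwd) || return 1
  # Assumption: the user-level file is in its default location, and it doesn't count.
  user_file="${HOME%/}/.claude/CLAUDE.md"
  while :; do
    for name in CLAUDE.md .claude/CLAUDE.md CLAUDE.local.md; do
      file="${dir%/}/$name"
      if [ -e "$file" ] && [ "$file" != "$user_file" ]; then
        echo "$file"
      fi
    done
    parent=$(dirname "$dir")
    if [ "$parent" = "$dir" ] || [ "$parent" = "/" ]; then break; fi # Claude Code skips the filesystem root when it checks parent directories.
    dir=$parent
  done
}
```

If `find_blocking_files .` prints nothing, move on to the version and `/config` checks.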

To check whether Claude read your `AGENTS.md`, run `/memory` and look for its path in the list.

Before v2.1.280, `/memory` and `/context` didn't list an `AGENTS.md` that Claude read directly. On those versions, ask Claude what its project instructions say instead.

If you want to keep the `CLAUDE.md` you found, or your session can't load `AGENTS.md`, [add a `CLAUDE.md` next to your `AGENTS.md` that imports it](#share-one-file-with-other-coding-tools).

### I don't know what auto memory saved

Run `/memory` to open what Claude has saved. If you see the **Open auto-memory folder** option, select it to read, edit, or delete the [markdown files](#storage-location).

### My CLAUDE.md is too large

Files over 200 lines consume more context and may reduce adherence. Claude Code skips a file over 4 MiB. Use [path-scoped rules](#path-specific-rules) to load instructions only when Claude works with matching files, or trim content that isn't needed in every session. Splitting into [`@path` imports](#import-additional-files) helps organization but doesn't reduce context, since imported files load with the CLAUDE.md importing them.

In the terminal, `/status` shows a warning when a CLAUDE.md, rules file, or `@path` import that loads at session start is too large. With a 200K context window, the warning starts at 40,000 characters per file. You also see a warning when files under that size together exceed a combined limit.

The [`/doctor`](/docs/en/commands#all-commands) checkup proposes trims for a checked-in CLAUDE.md: it cuts content Claude can derive from the codebase, such as directory layouts, dependency lists, and architecture overviews, and keeps pitfalls, rationale, and conventions that differ from tool defaults.

> [!NOTE]
>
> Keep each path-scoped rules file within [its own per-file size limit](#claude-ignores-the-end-of-my-subdirectory-claude-md), because Claude receives only the start of a file that's over it.

### Claude ignores the end of my subdirectory CLAUDE.md

When a subdirectory `CLAUDE.md` or a rules file that loads on demand is over a per-file size limit, Claude receives only the start of it. That part ends with a note telling Claude to read the rest with the Read tool, and until Claude chooses to, the later instructions aren't in its context.

Check whether your file is over the limit, and shrink it if it is:

1. Confirm that the limit applies to your file. It covers these files, which load on demand:
   * `CLAUDE.md` and `CLAUDE.local.md` in a subdirectory of the directory where you started Claude Code, and the files they [import](#import-additional-files) with `@path`
   * Rules files in a subdirectory's `.claude/rules/`
   * [Path-scoped rules](#path-specific-rules) in your project's `.claude/rules/` or in `~/.claude/rules/`
2. Find the limit for your session's [context window](/docs/en/model-config#extended-context):
   * **200K context window**: 40,000 characters
   * **1M context window**: 200,000 characters on Claude Opus 4.6 and Claude Sonnet 4.6, and 150,000 characters on later models
3. In Bash or Zsh, run `wc -m path/to/CLAUDE.md` to print your file's character count.
4. Compare the count with your limit:
   * **Over the limit**: trim the file, or move part of it into one or more rules files, which each count against the limit on their own
   * **Under the limit**: look for another cause under [Claude isn't following my CLAUDE.md](#claude-isn’t-following-my-claude-md)
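
To check a whole project at once, you could combine these steps in a sketch like this. The `find_oversized` name is hypothetical. It doesn't follow `@path` imports or scan `~/.claude/rules/`, and it can also report project rules without `paths:` frontmatter, which load at launch:

```bash theme={null}
# Hypothetical helper: prints "<characters> <path>" (tab-separated) for
# instruction files under directory $1 that exceed $2 characters.
find_oversized() {
  root=${1%/}
  limit=$2
  # -mindepth 2 skips the root CLAUDE.md and CLAUDE.local.md, and the
  # "! -path" test skips .claude/CLAUDE.md, since those load at launch.
  find "$root" -mindepth 2 -type f \
    \( -name CLAUDE.md -o -name CLAUDE.local.md -o -path '*/.claude/rules/*.md' \) \
    ! -path "$root/.claude/CLAUDE.md" |
    while IFS= read -r file; do
      count=$(( $(wc -m < "$file") ))
      if [ "$count" -gt "$limit" ]; then
        printf '%s\t%s\n' "$count" "$file"
      fi
    done
}
```

With a 200K context window, run `find_oversized . 40000` from the directory where you start Claude Code.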

Before v2.1.309, Claude Code didn't apply this limit to files that load on demand.

### Instructions seem lost after `/compact`

Project-root CLAUDE.md survives compaction: after `/compact`, Claude re-reads it from disk and re-injects it into the session. Rules with [`paths:` frontmatter](#path-specific-rules) load again on demand, and so do a subdirectory's CLAUDE.md and `.claude/rules/` files.

If an instruction disappeared after compaction, either you gave it only in conversation, or it's in a file that loads on demand and hasn't loaded again yet. Add conversation-only instructions to CLAUDE.md to make them persist. See [What survives compaction](/docs/en/context-window#what-survives-compaction).

See [Write effective instructions](#write-effective-instructions) for guidance on size, structure, and specificity.

## Related resources

* [Debug your configuration](/docs/en/debug-your-config): diagnose why CLAUDE.md or settings aren't taking effect
* [Skills](/docs/en/skills): package repeatable workflows that load on demand
* [Settings](/docs/en/settings): configure Claude Code behavior with settings files
* [Subagent memory](/docs/en/sub-agents#enable-persistent-memory): let subagents maintain their own auto memory