# Claude Code on mobile
Source: https://code.claude.com/docs/en/mobile

Start, monitor, and steer Claude Code tasks from your phone with the Claude app for iOS and Android.

The Claude app for [iOS](https://apps.apple.com/us/app/claude-by-anthropic/id6473753684) and [Android](https://play.google.com/store/apps/details?id=com.anthropic.claude) is a client for Claude Code sessions. From your phone you reach [cloud sessions](#start-and-monitor-cloud-sessions) and [projects](/docs/en/claude-projects) in the cloud, or a session running on your own machine through [Remote Control](#continue-a-local-session-with-remote-control).

## Get the app

**1. Download the Claude app**

Install the Claude app for [iOS](https://apps.apple.com/us/app/claude-by-anthropic/id6473753684) or [Android](https://play.google.com/store/apps/details?id=com.anthropic.claude). On an iPad, install the same iOS app.

> [!TIP]
>
> Run `/mobile` in a Claude Code session to show a QR code for [claude.ai/mobile](https://claude.ai/mobile), which opens the right app store for your phone. `/ios` and `/android` do the same thing.

**2. Sign in**

Sign in with the same claude.ai account you use for Claude Code, and the same organization if you belong to one. Cloud sessions and Remote Control require a claude.ai account, so they aren't reachable with an Anthropic Console API key or from a third-party provider such as Amazon Bedrock.

**3. Open the Code tab**

Tap **Code** in the app's navigation to reach your sessions, or open [claude.ai/code/new](https://claude.ai/code/new) on your phone to start a new Code session in the app. If the tabs show only icons, Code is the square with `< >` inside.

If you don't see the Code tab, your plan or organization may not include these features; see [availability by subscription plan](/docs/en/feature-availability#availability-by-subscription-plan).

If you see **Not available in this app** or **Not available in a mobile browser**, ask an [Owner](/docs/en/server-managed-settings#access-control) whether your organization [restricts access to the Claude mobile apps](https://support.claude.com/en/articles/18704443-restrict-access-to-claude-mobile-apps).

## Work from your phone

From the app you can start cloud sessions, open a project, or drive a Claude Code session running on your computer.

| Feature | What you connect to | When to use |
| :- | :- | :- |
| [Cloud sessions](/docs/en/claude-code-on-the-web) | A session on cloud infrastructure, Anthropic-managed by default | Your repository is on GitHub and the task should keep running after you put your phone away. See the [cloud quickstart](/docs/en/web-quickstart) to set up. |
| [Projects](/docs/en/claude-projects) | A conversation where Claude coordinates parallel threads of work and reports back | You have a stream of related work rather than one task and want to see which threads finished or need you. |
| [Remote Control](/docs/en/remote-control) | A Claude Code session running on your computer | The work needs your local filesystem, tools, or MCP servers. |

If your computer will be off, use a cloud session or a project. Remote Control works only while your machine is on and running Claude Code or the Desktop app.
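
The choice between the three features can be sketched as a small decision rule. This is one reading of the table above, not an official selector: the function `choose_feature`, its parameters, and the order of the checks are all assumptions made for illustration.

```python
def choose_feature(needs_local_resources, computer_stays_on, is_stream_of_work):
    """Hypothetical helper: suggest which feature fits a piece of work."""
    if needs_local_resources:
        # Local files, tools, or MCP servers point to Remote Control,
        # which needs the computer to stay on.
        if not computer_stays_on:
            raise ValueError("Remote Control needs the computer to stay on")
        return "Remote Control"
    if is_stream_of_work:
        # Several related threads of work rather than one task.
        return "Projects"
    # Assumption: the remaining case is a single task on a GitHub repository.
    return "Cloud sessions"


print(choose_feature(False, False, False))  # prints "Cloud sessions"
```

The local check comes first in this sketch because it is the one case that depends on the state of your computer.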

For more options, see [work when you are away from your terminal](/docs/en/platforms#work-when-you-are-away-from-your-terminal).

### Start and monitor cloud sessions

To start a cloud session with [GitHub connected](/docs/en/web-quickstart#connect-github), select a repository and branch from the Code tab, then describe the task and submit it.

Open a session in the app to check progress, answer Claude's questions, or steer it in a new direction. You can also tell Claude to [watch a pull request](/docs/en/claude-code-on-the-web#auto-fix-pull-requests) and address CI failures or review comments as they arrive. If a voice button appears next to the microphone in the empty message box, tap it to start a [voice call](/docs/en/desktop#talk-to-claude-in-a-voice-call).

### Continue a local session with Remote Control

Remote Control connects the Claude app to a Claude Code session running on your machine, so code execution and filesystem access stay local while you drive the session from your phone. Start the session on your computer with `claude remote-control`, or run `/remote-control` in a session that's already open. Then connect from your phone in one of two ways: have the terminal display a QR code and scan it, or open the Claude app, tap **Code**, and pick the session from the list. See [connect from another device](/docs/en/remote-control#connect-from-another-device) for each option.

When you add an attachment in the Claude app, it reaches the local session too:

* **Photos**: Claude sees attached photos directly as part of your message. Claude Code also saves each photo under `~/.claude/uploads/` and tells Claude the saved file path, so Claude can copy the image into files it creates.
* **Other files**: Claude Code downloads them to your machine and passes them to Claude as `@` file references.
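
To check on your computer that a photo arrived, you can look at the newest files in the uploads directory. This is a minimal sketch: the helper `recent_uploads` and its `limit` parameter are hypothetical, and it searches recursively because the layout inside `~/.claude/uploads/` is assumed to be unknown.

```python
from pathlib import Path

UPLOADS_DIR = Path.home() / ".claude" / "uploads"


def recent_uploads(directory=UPLOADS_DIR, limit=5):
    """Hypothetical helper: return the most recently modified files, newest first."""
    if not directory.is_dir():
        # The directory is missing, so there is nothing to list.
        return []
    # Assumption: files may sit in subdirectories, so search recursively.
    files = [path for path in directory.rglob("*") if path.is_file()]
    files.sort(key=lambda path: path.stat().st_mtime, reverse=True)
    return files[:limit]


for upload in recent_uploads():
    print(upload)
```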

For requirements, invocation modes, and troubleshooting, see the [Remote Control overview](/docs/en/remote-control).

### Get push notifications

When Remote Control is active, Claude can send push notifications to your phone when a long-running task finishes or when it needs a decision from you. You can also ask for one in your prompt, such as `notify me when the tests finish`. See [mobile push notifications](/docs/en/remote-control#mobile-push-notifications) for the two `/config` toggles and delivery troubleshooting.

To turn on push notifications for your projects, see [Get project notifications on your phone](/docs/en/claude-projects#get-project-notifications-on-your-phone).

### Start a session from a link

Add query parameters to `https://claude.ai/code/new` to send someone to the Claude mobile app's new-session page with the prompt, repository, branch, permission mode, or model already filled in.

This link opens the page with `acme/web-gateway` selected, Plan mode on, and a prompt in the box, ready to review and send:

```text
https://claude.ai/code/new?repo=acme/web-gateway&mode=plan&q=Find%20why%20the%20deploy%20failed
```

The link accepts the following parameters. URL-encode each value, writing spaces as `%20` rather than `+`.

| Parameter | Value |
| :- | :- |
| `q` | Text for the prompt box. The alias `prompt` is also accepted |
| `repo` | A GitHub repository to select, written `owner/name` |
| `branch` | A branch of that repository to select. Requires `repo` |
| `mode` | `plan` to select [Plan mode](/docs/en/permission-modes#analyze-before-you-edit-with-plan-mode), or `code` to select Accept edits mode for a cloud session and Manual mode for a [Remote Control](#continue-a-local-session-with-remote-control) session |
| `model` | A model ID such as `claude-sonnet-5-5`. The session runs on that model, and the default model of whoever opens the link doesn't change. Requires the Claude app for iOS, version 1.261109 or later, or for Android, version 1.261118 or later |
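
If you generate these links from a script, a minimal sketch might look like the following. The helper `build_session_link` is hypothetical, and leaving `/` unescaped is an assumption based on the `acme/web-gateway` example link.

```python
from urllib.parse import quote, urlencode

BASE_URL = "https://claude.ai/code/new"


def build_session_link(q=None, repo=None, branch=None, mode=None, model=None):
    """Hypothetical helper: build a prefilled new-session link."""
    if branch and not repo:
        raise ValueError("branch requires repo")
    if mode not in (None, "plan", "code"):
        raise ValueError("mode must be 'plan' or 'code'")

    params = {"repo": repo, "branch": branch, "mode": mode, "model": model, "q": q}
    # Drop parameters that were not provided.
    params = {name: value for name, value in params.items() if value}
    if not params:
        return BASE_URL

    # quote_via=quote writes spaces as %20; the default, quote_plus, writes +.
    # Assumption: "/" can stay unescaped, as in owner/name.
    query = urlencode(params, quote_via=quote, safe="/")
    return f"{BASE_URL}?{query}"


link = build_session_link(
    q="Find why the deploy failed", repo="acme/web-gateway", mode="plan"
)
print(link)
# https://claude.ai/code/new?repo=acme/web-gateway&mode=plan&q=Find%20why%20the%20deploy%20failed
```

Encoding the values also keeps characters such as `&` in a prompt from being read as the start of another parameter.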

The app ignores `model` and keeps the default model of the person opening the link in any of these cases:

* They can't choose the linked model in their model picker
* Their organization sets the model for them
* The linked model supports [Auto mode](/docs/en/permission-modes#eliminate-prompts-with-auto-mode) and their default model doesn't, because the app doesn't let a link give anyone access to Auto mode

On some Android accounts, the app also ignores `mode=code` and any linked model that doesn't support Auto mode.
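
The rules for `model` can be restated as a sketch that returns the model a session would run on. It is not the app's implementation: `effective_model`, its parameters, and the model names `model-a` and `model-b` are hypothetical, and it assumes an app version recent enough to read `model`.

```python
def effective_model(linked, default, selectable, auto_capable,
                    org_sets_model=False, restricted_android=False):
    """Hypothetical restatement of when a linked model is honored."""
    if linked not in selectable:
        return default  # Not offered in the person's model picker.
    if org_sets_model:
        return default  # The organization sets the model.
    if linked in auto_capable and default not in auto_capable:
        return default  # A link can't give access to Auto mode.
    if restricted_android and linked not in auto_capable:
        # Assumption: this flag stands in for "some Android accounts".
        return default
    return linked


# Hypothetical models: only model-b supports Auto mode.
selectable = {"model-a", "model-b"}
auto_capable = {"model-b"}

print(effective_model("model-b", "model-a", selectable, auto_capable))  # model-a
print(effective_model("model-a", "model-b", selectable, auto_capable))  # model-a
```

In the first call the link is ignored because it would add Auto mode support. In the second it is honored because it doesn't.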

If the app isn't installed, the link opens in the browser instead, which reads the [prefill parameters for claude.ai/code](/docs/en/web-quickstart#pre-fill-sessions) and ignores `branch`, `mode`, and `model`.
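
Before sharing a link with people who may not have the app, you might check which of its parameters a browser would skip. This sketch uses a hypothetical helper, `ignored_in_browser`, and assumes only the three parameters named above are affected.

```python
from urllib.parse import parse_qs, urlsplit

# Assumption: these are the only parameters the browser ignores.
BROWSER_IGNORED = ("branch", "mode", "model")


def ignored_in_browser(link):
    """Hypothetical helper: list the link's parameters a browser would ignore."""
    present = parse_qs(urlsplit(link).query)
    return [name for name in BROWSER_IGNORED if name in present]


example = (
    "https://claude.ai/code/new"
    "?repo=acme/web-gateway&mode=plan&q=Find%20why%20the%20deploy%20failed"
)
print(ignored_in_browser(example))  # ['mode']
```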

## Limitations

The mobile client covers most of what a session needs, with these limitations:

* **Local-only commands**: commands such as `/resume` don't work from the app. The [Remote Control limitations](/docs/en/remote-control#limitations) list the commands that do work from mobile and how their behavior differs.
* **Permission modes**: cloud sessions offer Accept edits, Plan, and Auto, and Remote Control sessions offer Manual, Accept edits, Plan, and Auto. You can't select Bypass permissions from the app in either case. See [switch permission modes](/docs/en/permission-modes#switch-permission-modes) for when Auto is available.

## Related resources

* [Platforms and integrations](/docs/en/platforms): compare every surface Claude Code runs on
* [Use Claude Code in the cloud](/docs/en/claude-code-on-the-web): how cloud sessions run and how to move work to and from your terminal
* [Configure cloud environments](/docs/en/cloud-environments): network access levels, environment variables, and setup scripts for cloud sessions
* [Remote Control](/docs/en/remote-control): continue a local session from any device
* [Channels](/docs/en/channels): ask Claude something from your phone via Telegram, Discord, or iMessage while the work runs on your machine