# Overview
Source: https://code.claude.com/docs/en/overview

Claude Code is an agentic coding tool that reads your codebase, edits files, runs commands, and integrates with your development tools. It's available in your terminal, IDE, desktop app, and browser.

Use it to build features, fix bugs, and automate development tasks. It understands your entire codebase and can work across multiple files and tools to complete a task.

## Get started

Claude Code runs on several surfaces: the terminal, IDE extensions, a desktop app, and the web. Choose one from the tabs below to get started. These surfaces work with a [Claude subscription](https://claude.com/pricing?utm_source=claude_code\&utm_medium=docs\&utm_content=overview_pricing). The Terminal CLI, VS Code, and JetBrains also support an [Anthropic Console](https://platform.claude.com/) account and [third-party providers](/docs/en/third-party-integrations).

> [tab] Terminal
>
> The full-featured CLI for working with Claude Code directly in your terminal. Edit files, run commands, and manage your entire project from the command line.
>
> To install Claude Code, open a terminal and run the command for your system. If you haven't used a terminal before, the [terminal guide](/docs/en/terminal-guide) shows how to open one and paste the command.
>
> > [tab] Native Install (Recommended)
> >
> > **macOS, Linux, WSL:**
> >
> > ```bash theme={null}
> > curl -fsSL https://claude.ai/install.sh | bash
> > ```
> >
> > On Windows, your prompt shows `PS C:\` when you're in PowerShell and `C:\` without the `PS` when you're in CMD.
> >
> > **Windows PowerShell:**
> >
> > ```powershell theme={null}
> > irm https://claude.ai/install.ps1 | iex
> > ```
> >
> > **Windows CMD:**
> >
> > ```batch theme={null}
> > curl -fsSL https://claude.ai/install.cmd -o install.cmd && install.cmd && del install.cmd
> > ```
> >
> > The install command shows no progress while it downloads Claude Code. When the installer finishes, open a new terminal window and run `claude --version`. A working installation prints a version number.
> >
> > If the install or `claude --version` fails, the fix depends on the error:
> >
> > * **`command not found` or `not recognized` for `claude`**: see [Verify your PATH](/docs/en/troubleshoot-install#verify-your-path).
> > * **`The token '&&' is not a valid statement separator`**: you're in PowerShell, so run the PowerShell command.
> > * **`'irm' is not recognized as an internal or external command`**: you're in CMD, so run the CMD command.
> > * **`syntax error near unexpected token '<'`, a `403`, or any other error**: see [Troubleshoot installation](/docs/en/troubleshoot-install#find-your-error) to match the error to a fix and for alternative install methods.
> >
> > [Git for Windows](https://git-scm.com/downloads/win) is recommended on native Windows so Claude Code can use the Bash tool. If Git for Windows is not installed, Claude Code uses PowerShell as the shell tool instead. WSL setups do not need Git for Windows.
> >
> > > [!NOTE]
> > >
> > > Native installations automatically update in the background to keep you on the latest version.
>
> > [tab] Homebrew
> >
> > ```bash theme={null}
> > brew install --cask claude-code
> > ```
> >
> > Homebrew offers two casks. `claude-code` tracks the stable release channel, which is typically about a week behind and skips releases with major regressions. `claude-code@latest` tracks the latest channel and receives new versions as soon as they ship.
> >
> > > [!NOTE]
> > >
> > > Homebrew installations do not auto-update. Run `brew upgrade claude-code` or `brew upgrade claude-code@latest`, depending on which cask you installed, to get the latest features and security fixes.
>
> > [tab] WinGet
> >
> > ```powershell theme={null}
> > winget install Anthropic.ClaudeCode
> > ```
> >
> > > [!NOTE]
> > >
> > > WinGet installations do not auto-update. Run `winget upgrade Anthropic.ClaudeCode` periodically to get the latest features and security fixes.
>
> You can also install with [apt, dnf, or apk](/docs/en/setup#install-with-linux-package-managers) on Debian, Fedora, RHEL, and Alpine.
>
> Then start Claude Code in any project. Replace `your-project` with the path to a project directory on your machine:
>
> ```bash theme={null}
> cd your-project
> claude
> ```
>
> Claude Code prompts you to log in on first use. If you've set the `ANTHROPIC_API_KEY` environment variable, it asks whether to use that key, and approving the key skips the login prompt. [Continue with the Quickstart →](/docs/en/quickstart)
>
> > [!TIP]
> >
> > See [advanced setup](/docs/en/setup) for installation options, manual updates, or uninstallation instructions. Visit [installation troubleshooting](/docs/en/troubleshoot-install) if you hit issues.
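
The terminal install checks and update rules can be collected into a short script. This is a minimal sketch for macOS, Linux, or WSL. The helper names `check_cli` and `update_command` and the method labels (`native`, `brew`, `brew-latest`, `winget`) are hypothetical, while the update commands are the ones from the install notes.

```bash
# Hypothetical helper: print a command's version, or fail if it isn't on PATH.
check_cli() {
  local name="$1"
  if command -v "$name" >/dev/null 2>&1; then
    "$name" --version
  else
    echo "$name not found on PATH" >&2
    return 1
  fi
}

# Hypothetical helper: print the manual update command for an install method.
# The method labels are made up for this sketch.
update_command() {
  case "$1" in
    native)      echo "none (updates automatically in the background)" ;;
    brew)        echo "brew upgrade claude-code" ;;
    brew-latest) echo "brew upgrade claude-code@latest" ;;
    winget)      echo "winget upgrade Anthropic.ClaudeCode" ;;
    *)           echo "unknown install method: $1" >&2; return 1 ;;
  esac
}

check_cli claude || echo "Open a new terminal, then check your PATH."
update_command brew
```

The script prints the update command instead of running it, so you can review it first.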

> [tab] VS Code
>
> The VS Code extension provides inline diffs, @-mentions, plan review, and conversation history directly in your editor.
>
> * [Install for VS Code](vscode:extension/anthropic.claude-code)
> * [Install for Cursor](cursor:extension/anthropic.claude-code)
>
> Or search for "Claude Code" in the Extensions view (`Cmd+Shift+X` on Mac, `Ctrl+Shift+X` on Windows/Linux). After installing, open the Command Palette (`Cmd+Shift+P` / `Ctrl+Shift+P`), type "Claude Code", and select **Open in New Tab**.
>
> [Get started with VS Code →](/docs/en/vs-code#get-started)

> [tab] Desktop app
>
> A standalone app for running Claude Code outside your IDE or terminal. Review diffs visually, run multiple sessions side by side, schedule recurring tasks, and start cloud sessions.
>
> Download and install:
>
> * [macOS](https://claude.ai/api/desktop/darwin/universal/dmg/latest/redirect?utm_source=claude_code\&utm_medium=docs) (Intel and Apple Silicon)
> * [Windows](https://claude.ai/api/desktop/win32/x64/setup/latest/redirect?utm_source=claude_code\&utm_medium=docs) (x64)
> * [Windows ARM64](https://claude.ai/api/desktop/win32/arm64/setup/latest/redirect?utm_source=claude_code\&utm_medium=docs)
> * On Ubuntu or Debian, where the app is in beta, install it with apt by following the [Linux install instructions](/docs/en/desktop-linux)
>
> After installing, open Claude, sign in, and click the **Code** tab to start coding. The app includes Claude Code, so you don't need to install the CLI separately.
>
> [Learn more about the desktop app →](/docs/en/desktop-quickstart)

> [tab] Web
>
> Run Claude Code in your browser with no local setup. Kick off long-running tasks and check back when they're done, work on repos you don't have locally, or run multiple tasks in parallel. For a longer body of work, create a [project](/docs/en/claude-projects) and let Claude coordinate the parallel sessions for you. It's available in desktop browsers and in [the Claude app for iOS and Android](/docs/en/mobile).
>
> Start coding at [claude.ai/code](https://claude.ai/code).
>
> [Get started →](/docs/en/web-quickstart)

> [tab] JetBrains
>
> A plugin for IntelliJ IDEA, PyCharm, WebStorm, and other JetBrains IDEs with interactive diff viewing and selection context sharing.
>
> Install the [Claude Code plugin](https://plugins.jetbrains.com/plugin/27310-claude-code-beta-) from the JetBrains Marketplace and restart your IDE. The plugin requires the Claude Code CLI, installed separately; see the [JetBrains setup steps](/docs/en/jetbrains#installation).
>
> [Get started with JetBrains →](/docs/en/jetbrains)

## What you can do

Here are some of the ways you can use Claude Code:

> [accordion] Automate the work you keep putting off
>
> Claude Code handles the tedious tasks that eat up your day: writing tests for untested code, fixing lint errors across a project, resolving merge conflicts, updating dependencies, and writing release notes.
>
> ```bash theme={null}
> claude "write tests for the auth module, run them, and fix any failures"
> ```

> [accordion] Build features and fix bugs
>
> Describe what you want in plain language. Claude Code plans the approach, writes the code across multiple files, and verifies it works.
>
> For bugs, paste an error message or describe the symptom. Claude Code traces the issue through your codebase, identifies the root cause, and implements a fix. See [common workflows](/docs/en/common-workflows) for more examples.
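
Instead of pasting an error message by hand, you can pipe it in. This sketch assumes `claude` is installed and you're logged in. The function name `explain_failure` and the prompt wording are hypothetical.

```bash
# Hypothetical helper: run a command and, if it fails, send its output to Claude.
explain_failure() {
  local output rc
  # Capture stdout and stderr together, and record the exit code.
  output="$("$@" 2>&1)" && rc=0 || rc=$?
  if [ "$rc" -eq 0 ]; then
    echo "command succeeded; nothing to diagnose"
    return 0
  fi
  # The captured output goes to Claude on stdin; the prompt text is an example.
  printf '%s\n' "$output" |
    claude -p "This command failed: $*. Find the root cause and suggest a fix."
}
```

For example, `explain_failure npm test` calls Claude only when the test run exits with a nonzero status.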

> [accordion] Create commits and pull requests
>
> Claude Code works directly with git. It stages changes, writes commit messages, creates branches, and opens pull requests.
>
> ```bash theme={null}
> claude "commit my changes with a descriptive message"
> ```
>
> In CI, you can automate code review and issue triage with [GitHub Actions](/docs/en/github-actions) or [GitLab CI/CD](/docs/en/gitlab-ci-cd).

> [accordion] Connect your tools with MCP
>
> The [Model Context Protocol (MCP)](/docs/en/mcp) is an open standard for connecting AI tools to external data sources. With MCP, Claude Code can read your design docs in Google Drive, update tickets in Jira, pull data from Slack, or use your own custom tooling. The [MCP quickstart](/docs/en/mcp-quickstart) connects your first server end to end.
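
To show what connecting your own tooling might look like, this sketch writes a project-level MCP configuration. It assumes Claude Code reads a `.mcp.json` file with an `mcpServers` key from the project root, so confirm the format against the MCP docs. The server name `my-tools` and the script `./tools/mcp-server.js` are hypothetical.

```bash
# Write to a scratch directory so no real project files are overwritten.
project="$(mktemp -d)"

# Assumption: .mcp.json with an "mcpServers" map is the project-level format.
# "my-tools" and ./tools/mcp-server.js are hypothetical placeholders.
cat > "$project/.mcp.json" <<'EOF'
{
  "mcpServers": {
    "my-tools": {
      "command": "node",
      "args": ["./tools/mcp-server.js"]
    }
  }
}
EOF

echo "wrote $project/.mcp.json"
```

Committing a file like this to the repo lets teammates share the same server definition.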

> [accordion] Customize with instructions, skills, and hooks
>
> [`CLAUDE.md`](/docs/en/memory) is a markdown file in your project root that Claude Code reads at the start of every session. Use it to record coding standards, architecture decisions, preferred libraries, and review checklists. If your repository already has an `AGENTS.md` for other coding agents, Claude Code [can read that](/docs/en/memory#agents-md) in place of a `CLAUDE.md`. Claude also builds [auto memory](/docs/en/memory#auto-memory) as it works, saving what it learns across sessions without you writing anything.
>
> Create [skills](/docs/en/skills) to package repeatable workflows your team can share, like `/review-pr` or `/deploy-staging`.
>
> [Hooks](/docs/en/hooks) let you run shell commands before or after Claude Code actions, like auto-formatting after every file edit or running lint before a commit.
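
The three customization mechanisms can sit side by side in one repo. This sketch scaffolds a `CLAUDE.md`, a `/review-pr` skill, and a format-on-edit hook. The `.claude/` paths, the skill frontmatter, and the hook schema are assumptions to check against the skills and hooks docs. The file contents are hypothetical, and the hook assumes `jq` and Prettier are available.

```bash
# Write to a scratch directory so no real project files are overwritten.
project="$(mktemp -d)"
mkdir -p "$project/.claude/skills/review-pr"

# Instructions read at the start of every session (example content).
cat > "$project/CLAUDE.md" <<'EOF'
# Project conventions
- Run the test suite before committing.
- Prefer small, focused functions.
EOF

# Assumption: a skill lives at .claude/skills/<name>/SKILL.md with this frontmatter.
cat > "$project/.claude/skills/review-pr/SKILL.md" <<'EOF'
---
name: review-pr
description: Review the current branch against the team checklist.
---
Read the diff against main, then list bugs, missing tests, and style issues.
EOF

# Assumption: a PostToolUse hook receives JSON on stdin with tool_input.file_path.
# This one passes each edited file's path to Prettier.
cat > "$project/.claude/settings.json" <<'EOF'
{
  "hooks": {
    "PostToolUse": [
      {
        "matcher": "Edit|Write",
        "hooks": [
          {
            "type": "command",
            "command": "jq -r '.tool_input.file_path' | xargs npx prettier --write"
          }
        ]
      }
    ]
  }
}
EOF

echo "scaffolded example config in $project"
```

`CLAUDE.md` and skills give Claude instructions to follow, while a hook is a shell command that runs on a matching event. That makes hooks a better fit for steps like formatting that should happen every time.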

> [accordion] Run agents in parallel and build custom agents
>
> Spawn [multiple Claude Code agents](/docs/en/sub-agents) that work on different parts of a task simultaneously. A lead agent coordinates the work, assigns subtasks, and merges results.
>
> To run several full sessions in parallel and watch them from one screen, use [background agents](/docs/en/agent-view). For fully custom workflows, the [Agent SDK](/docs/en/agent-sdk/overview) lets you build your own agents powered by Claude Code's tools and capabilities, with full control over orchestration, tool access, and permissions.
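
As a rough illustration of splitting a task across agents, this sketch defines two specialized subagents that a lead agent could delegate to. It assumes project subagents are markdown files in `.claude/agents/` with `name`, `description`, and `tools` frontmatter, so check the subagents docs for the current format. The helper `define_agent` and both agent names are hypothetical.

```bash
# Write to a scratch directory so no real project files are overwritten.
project="$(mktemp -d)"
mkdir -p "$project/.claude/agents"

# Hypothetical helper: write one subagent definition file.
# Assumption: the frontmatter fields below match the subagent format.
define_agent() {
  local name="$1" description="$2" tools="$3" prompt="$4"
  cat > "$project/.claude/agents/$name.md" <<EOF
---
name: $name
description: $description
tools: $tools
---
$prompt
EOF
}

# A read-only reviewer, and a test writer that can edit files and run commands.
define_agent security-reviewer "Reviews code for security issues." \
  "Read, Grep, Glob" "Report vulnerabilities with file and line references."
define_agent test-writer "Writes and runs tests for changed code." \
  "Read, Edit, Write, Bash" "Add tests for changed code and fix any failures."

ls "$project/.claude/agents"
```

Limiting the reviewer to read-only tools keeps it from changing files while another agent edits them.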

> [accordion] Pipe, script, and automate with the CLI
>
> Claude Code is composable and follows the Unix philosophy. Pipe logs into it, run it in CI, or chain it with other tools:
>
> ```bash theme={null}
> # Analyze recent log output
> tail -200 app.log | claude -p "Slack me if you see any anomalies"
>
> # Automate translations in CI
> claude -p "translate new strings into French and raise a PR for review"
>
> # Bulk operations across files
> git diff main --name-only | claude -p "review these changed files for security issues"
> ```
>
> See the [CLI reference](/docs/en/cli-reference) for the full set of commands and flags.
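
In a CI script, it can help to skip the call when there's nothing to review. This sketch wraps the `git diff` pipeline in a hypothetical function, `review_changed_files`, and assumes `git` and an authenticated `claude` are available.

```bash
# Hypothetical helper: review files changed relative to a base ref (default: main).
review_changed_files() {
  local base="${1:-main}" files
  # Fail early if git can't compute the diff, such as for an unknown ref.
  files="$(git diff "$base" --name-only)" || return 1
  if [ -z "$files" ]; then
    echo "no changes against $base"
    return 0
  fi
  # Send the file list to Claude on stdin.
  printf '%s\n' "$files" |
    claude -p "review these changed files for security issues"
}
```

For example, `review_changed_files origin/main > review.txt` saves the review so a later CI step can use it.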

> [accordion] Schedule recurring tasks
>
> Run Claude on a schedule to automate work that repeats: morning PR reviews, overnight CI failure analysis, weekly dependency audits, or syncing docs after PRs merge.
>
> * [Cloud scheduled tasks](/docs/en/routines), formerly called routines, run in the cloud, so they keep running even when your computer is off. They can also trigger on API calls or GitHub events. Create them from the web, from the Desktop app, or by running `/schedule` in the CLI.
> * [Desktop scheduled tasks](/docs/en/desktop-scheduled-tasks) run on your machine, with direct access to your local files and tools.
> * [`/loop`](/docs/en/scheduled-tasks) repeats a prompt within a CLI session for quick polling.
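
For comparison, quick polling can also be approximated with a plain shell loop around `claude -p`. This is a stand-in rather than a description of how `/loop` works, and the function name `poll_prompt` is hypothetical.

```bash
# Hypothetical helper: run the same prompt COUNT times, INTERVAL seconds apart.
poll_prompt() {
  local count="$1" interval="$2" prompt="$3" i=1
  while [ "$i" -le "$count" ]; do
    claude -p "$prompt"
    # Don't sleep after the final run.
    if [ "$i" -lt "$count" ]; then
      sleep "$interval"
    fi
    i=$((i + 1))
  done
}
```

For example, `poll_prompt 6 300 "summarize any new errors in app.log"` runs six times with a five-minute pause between runs. Each run is a separate invocation rather than a turn in one session, and the loop stops when your shell exits or your computer shuts down.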

> [accordion] Work from anywhere
>
> Sessions aren't tied to a single surface. Move work between them as your context changes:
>
> * Step away from your desk and keep working from your phone or any browser with [Remote Control](/docs/en/remote-control).
> * Start a long-running task on the [web](/docs/en/claude-code-on-the-web) or the [Claude mobile app](/docs/en/mobile), then pull it into your terminal with `claude --teleport`. Teleport requires a claude.ai subscription.
> * Run `/desktop` to continue your current terminal session in the [Desktop app](/docs/en/desktop), where you can review diffs visually. The command requires a [supported platform and sign-in](/docs/en/desktop#coming-from-the-cli).
> * Route tasks from team chat on Team and Enterprise plans: mention `@Claude` in [Slack](https://claude.com/docs/claude-tag/overview) with a bug report and get a pull request back.

## Use Claude Code everywhere

Each [surface](/docs/en/glossary#surface) connects to the same underlying Claude Code engine, so your repo's `CLAUDE.md` files, settings, and MCP servers work across all of them.

Beyond the [Terminal](/docs/en/quickstart), [VS Code](/docs/en/vs-code), [JetBrains](/docs/en/jetbrains), [Desktop](/docs/en/desktop), and [Web](/docs/en/claude-code-on-the-web) surfaces above, Claude Code integrates with CI/CD, chat, and browser workflows:

| What I want to do | Best option |
| - | - |
| Continue a local session from my phone or another device | [Remote Control](/docs/en/remote-control) |
| Push events from Telegram, Discord, iMessage, or my own webhooks into a session | [Channels](/docs/en/channels) |
| Start a task locally, continue on mobile | [`claude --cloud`](/docs/en/claude-code-on-the-web#from-terminal-to-cloud), then the [Claude mobile app](/docs/en/mobile) |
| Run Claude on a recurring schedule | [Cloud scheduled tasks](/docs/en/routines) or [Desktop scheduled tasks](/docs/en/desktop-scheduled-tasks) |
| Automate PR reviews and issue triage | [GitHub Actions](/docs/en/github-actions) or [GitLab CI/CD](/docs/en/gitlab-ci-cd) |
| Get automatic code review on every PR | [GitHub Code Review](/docs/en/code-review) |
| Route bug reports from Slack to pull requests | [Claude Tag](https://claude.com/docs/claude-tag/overview), on Team and Enterprise plans |
| Debug live web applications | [Chrome](/docs/en/chrome) |
| Build custom agents for your own workflows | [Agent SDK](/docs/en/agent-sdk/overview) |

## Next steps

Once you've installed Claude Code, these guides help you go deeper:

* [Quickstart](/docs/en/quickstart): walk through your first real task, from exploring a codebase to committing a fix
* [Store instructions and memories](/docs/en/memory): give Claude persistent instructions with CLAUDE.md files and auto memory
* [Common workflows](/docs/en/common-workflows) and [best practices](/docs/en/best-practices): patterns for getting the most out of Claude Code
* [Claude Academy](https://academy.claude.com/): free self-paced courses, including [Claude Code 101](https://academy.claude.com/courses/claude-code-101) and [Claude Code in Action](https://academy.claude.com/courses/claude-code-in-action)
* [A harness for every task](https://claude.com/blog/a-harness-for-every-task-dynamic-workflows-in-claude-code): how the Claude Code team uses [dynamic workflows](/docs/en/workflows) to orchestrate many subagents at once
* [Settings](/docs/en/settings): customize Claude Code for your workflow
* [Troubleshooting](/docs/en/troubleshooting): solutions for common issues
* [code.claude.com](https://code.claude.com/): demos, pricing, and product details