# Platforms and integrations
Source: https://code.claude.com/docs/en/platforms

Choose where to run Claude Code and what to connect it to. Compare the CLI, Desktop, VS Code, JetBrains, web, mobile, and integrations like Chrome, Slack, and CI/CD.

Claude Code runs the same underlying engine everywhere, but each surface is tuned for a different way of working. This page helps you pick the right platform for your workflow and connect the tools you already use.

## Where to run Claude Code

Choose a platform based on how you like to work and where your project lives. If your code is on a remote machine, run the CLI there or start an [SSH session](/docs/en/desktop-ssh) from Desktop.

| Platform | Best for | What you get |
| :- | :- | :- |
| [CLI](/docs/en/quickstart) | Terminal workflows, scripting, remote servers | Full feature set, [Agent SDK](/docs/en/headless), [computer use](/docs/en/computer-use) on macOS with a [supported plan](/docs/en/feature-availability#availability-by-subscription-plan), third-party providers |
| [Desktop](/docs/en/desktop) | Visual review, parallel sessions, managed setup | Diff viewer, app preview, [computer use](/docs/en/desktop#let-claude-use-your-computer) with a supported plan |
| [VS Code](/docs/en/vs-code) | Working inside VS Code without switching to a terminal | Inline diffs, integrated terminal, file context |
| [JetBrains](/docs/en/jetbrains) | Working inside IntelliJ, PyCharm, WebStorm, or other JetBrains IDEs | Diff viewer, selection sharing, terminal session |
| [Web](/docs/en/claude-code-on-the-web) | Long-running tasks that don't need much steering, or work that should continue when you're offline | Cloud sessions, Anthropic-managed by default, that keep running after you disconnect |
| [Mobile](/docs/en/mobile) | Starting and monitoring tasks while away from your computer | Cloud sessions from the Claude app for iOS and Android, [Remote Control](/docs/en/remote-control) for local sessions |
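
If your code is on a remote machine, one way to run the CLI there is to wrap it in an `ssh` call. This minimal sketch builds that command. The helper name, host, and project path are hypothetical, and it assumes `claude` is installed and on the `PATH` of the remote shell.

```python
import shlex


def remote_cli_command(host: str, project_dir: str) -> list[str]:
    """Hypothetical helper: build an ssh command that starts the CLI remotely."""
    # Quote the path because the remote shell parses this string.
    # Assumption: `claude` is on the remote shell's PATH.
    remote = f"cd {shlex.quote(project_dir)} && claude"
    # -t allocates a pseudo-terminal, which an interactive session needs.
    return ["ssh", "-t", host, remote]


# Hypothetical host and path: replace them with your own.
command = remote_cli_command("dev@devbox.example.com", "/srv/my app")
print(shlex.join(command))
```

Paste the printed command into your terminal, or pass `command` to `subprocess.run`.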

The CLI is the most complete surface for terminal-native work: scripting and the Agent SDK are CLI-only. Desktop and the IDE extensions trade some CLI-only features for visual review and tighter editor integration.

You can mix surfaces on the same project, because local sessions in the CLI, Desktop, and the IDE extensions read the same settings, `CLAUDE.md`, and `.mcp.json` files.
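
As a rough illustration of scripting the CLI, this sketch sends one prompt and captures the reply. It assumes `claude` is installed and authenticated and that `-p` runs a single prompt non-interactively; check the [headless docs](/docs/en/headless) for current flags. The helper names and prompt are hypothetical.

```python
import subprocess


def headless_command(prompt: str) -> list[str]:
    """Hypothetical helper: build a one-shot CLI invocation."""
    # Assumption: -p prints the response and exits instead of opening a session.
    return ["claude", "-p", prompt]


def ask_claude(prompt: str, project_dir: str) -> str:
    """Hypothetical helper: run the prompt in a project and return the reply."""
    result = subprocess.run(
        headless_command(prompt),
        cwd=project_dir,      # run from the directory holding the project files
        capture_output=True,  # collect stdout and stderr instead of streaming
        text=True,            # decode output to str
        check=True,           # raise CalledProcessError on a non-zero exit
    )
    return result.stdout.strip()


# Print the command only; call ask_claude() to actually run it.
print(headless_command("Summarize the README"))
```

Setting `cwd` to the project root should let the run find the same `CLAUDE.md` and `.mcp.json` that other local surfaces read.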

Third-party providers work in the CLI, [VS Code](/docs/en/vs-code#use-third-party-providers), and [JetBrains](/docs/en/feature-availability#features-available-on-every-provider) (which runs the CLI in your IDE's terminal). [Desktop](/docs/en/desktop) can [connect through an LLM gateway](/docs/en/llm-gateway-connect#desktop-app). To run Desktop's **Code** tab on a supported cloud provider, such as [Amazon Bedrock](/docs/en/amazon-bedrock) or [Claude Platform on AWS](/docs/en/claude-platform-on-aws), use [Claude Desktop on 3P](https://claude.com/docs/third-party/claude-desktop/overview).
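
For the CLI, a provider is typically selected through environment variables. This minimal sketch prepares an environment for Amazon Bedrock. It assumes the variables `CLAUDE_CODE_USE_BEDROCK` and `AWS_REGION` and that AWS credentials are already configured; confirm the details on the [Amazon Bedrock](/docs/en/amazon-bedrock) page. The helper name and region are hypothetical.

```python
import os


def bedrock_env(region: str) -> dict[str, str]:
    """Hypothetical helper: copy the current environment and add Bedrock settings."""
    env = dict(os.environ)  # copy, so the current process is left unchanged
    # Assumption: these variables route the CLI to Bedrock in the given region.
    env["CLAUDE_CODE_USE_BEDROCK"] = "1"
    env["AWS_REGION"] = region
    return env


# Example region only: use one where your account has model access.
env = bedrock_env("us-east-1")
print(env["CLAUDE_CODE_USE_BEDROCK"], env["AWS_REGION"])
```

Passing the result as `subprocess.run(["claude"], env=env)` scopes the provider choice to that one session instead of your whole shell.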

## Connect your tools

Integrations let Claude work with services outside your codebase.

| Integration | What it does | Use it for |
| :- | :- | :- |
| [Chrome](/docs/en/chrome) | Controls your browser with your logged-in sessions | Testing web apps, filling forms, automating sites without an API |
| [GitHub Actions](/docs/en/github-actions) | Runs Claude in your GitHub CI pipeline | Automated PR reviews, issue triage, scheduled maintenance |
| [GitLab CI/CD](/docs/en/gitlab-ci-cd) | Runs Claude in your GitLab CI pipeline | CI-driven automation on GitLab |
| [Code Review](/docs/en/code-review) | Reviews every PR automatically | Catching bugs before human review |
| [Claude Tag](https://claude.com/docs/claude-tag) | Runs `@Claude` as your organization's shared identity with admin-configured access | Shared team access on Team and Enterprise plans |

For services not listed here, such as Linear, Notion, Google Drive, or your own internal APIs, use [MCP servers](/docs/en/mcp) or [connectors](/docs/en/desktop#connect-external-tools).
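
To show how an internal API might be registered for a project, this sketch adds an entry to `.mcp.json` without overwriting existing servers. It assumes a top-level `mcpServers` object and an entry with `type` and `url` keys; see [MCP servers](/docs/en/mcp) for the authoritative format. The helper name, server names, and URLs are hypothetical.

```python
import json
import tempfile
from pathlib import Path


def add_http_server(project_dir: Path, name: str, url: str) -> dict:
    """Hypothetical helper: add or update one server entry in .mcp.json."""
    path = project_dir / ".mcp.json"
    # Load the existing file so other servers are preserved.
    config = json.loads(path.read_text()) if path.exists() else {}
    # Assumption: servers live under "mcpServers" with "type" and "url" keys.
    config.setdefault("mcpServers", {})[name] = {"type": "http", "url": url}
    path.write_text(json.dumps(config, indent=2) + "\n")
    return config


# Use a throwaway directory and hypothetical URLs for the demo.
with tempfile.TemporaryDirectory() as tmp:
    add_http_server(Path(tmp), "tickets", "https://tickets.example.com/mcp")
    config = add_http_server(Path(tmp), "wiki", "https://wiki.example.com/mcp")

print(json.dumps(config, indent=2))
```

Because local sessions in the CLI, Desktop, and the IDE extensions read the same `.mcp.json`, one entry should cover all of them.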

## Work when you are away from your terminal

Claude Code offers several ways to work when you're not at your terminal. They differ in what triggers the work, where Claude runs, and how much you need to set up.

| Option | Trigger | Claude runs on | Setup | Best for |
| :- | :- | :- | :- | :- |
| [Remote Control](/docs/en/remote-control) | Start or drive a session from [claude.ai/code](https://claude.ai/code) or the Claude mobile app | Your machine (CLI, Desktop, or VS Code) | Run [`claude remote-control` or `/remote-control`](/docs/en/remote-control#start-a-remote-control-session) | Steering in-progress work from another device |
| [Channels](/docs/en/channels) | Push events from a chat app like Telegram or Discord, or your own server | Your machine (CLI) | [Install a channel plugin](/docs/en/channels#quickstart) or [build your own](/docs/en/channels-reference) | Reacting to external events like CI failures or chat messages |
| [Self-hosted environments](/docs/en/self-hosted-environments) | Start a [cloud session](/docs/en/claude-code-on-the-web) and pick your organization's environment | Your organization's infrastructure | [Deploy runners](/docs/en/self-hosted-environments-quickstart), on Team and Enterprise plans | Cloud sessions that must run inside your network |
| [SSH sessions](/docs/en/desktop-ssh) | Start a session from the **Code** tab in [Claude Desktop](/docs/en/desktop) and pick your remote machine | A machine that you can log in to with `ssh`, such as a dev box or a cloud VM | [Add an SSH connection](/docs/en/desktop-ssh#connect-to-a-remote-machine-and-start-a-session) | Code on a remote machine, or tasks that [can keep running](/docs/en/desktop-ssh#leave-a-task-running) after you close your laptop |
| [Scheduled tasks](/docs/en/scheduled-tasks) | Set a schedule | [CLI](/docs/en/scheduled-tasks), [Desktop](/docs/en/desktop-scheduled-tasks), or [cloud](/docs/en/routines) | Pick a frequency | Recurring automation like daily reviews |
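
The table above can be read as a lookup on two questions: what triggers the work, and where Claude runs. This sketch encodes that reading. The helper name and the trigger and location labels are hypothetical simplifications, and it ignores plan requirements and setup effort.

```python
from typing import Optional

# Hypothetical labels that simplify the table's Trigger and "Claude runs on" columns.
OPTIONS = {
    ("manual", "your machine"): "Remote Control",
    ("event", "your machine"): "Channels",
    ("manual", "org infrastructure"): "Self-hosted environments",
    ("manual", "ssh host"): "SSH sessions",
    ("schedule", "your machine"): "Scheduled tasks",  # CLI or Desktop
    ("schedule", "cloud"): "Scheduled tasks",
}


def suggest_option(trigger: str, location: str) -> Optional[str]:
    """Hypothetical helper: return the matching row, or None if none matches."""
    return OPTIONS.get((trigger, location))


print(suggest_option("event", "your machine"))  # prints "Channels"
```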

If you're not sure where to start, [install the CLI](/docs/en/quickstart) and run it in a project directory. If you'd rather not use a terminal, [Desktop](/docs/en/desktop-quickstart) gives you the same engine with a graphical interface.

## Related resources

### Platforms

* [CLI quickstart](/docs/en/quickstart): install and run your first command in the terminal
* [Desktop](/docs/en/desktop): visual diff review, parallel sessions, and computer use
* [VS Code](/docs/en/vs-code): the Claude Code extension inside your editor
* [JetBrains](/docs/en/jetbrains): the plugin for IntelliJ, PyCharm, and other JetBrains IDEs
* [Web](/docs/en/claude-code-on-the-web): cloud sessions from your browser at claude.ai/code that keep running when you disconnect
* [Projects](/docs/en/claude-projects): one conversation where Claude coordinates many cloud sessions for a body of work and reports back
* [Mobile](/docs/en/mobile): the Claude app for [iOS](https://apps.apple.com/us/app/claude-by-anthropic/id6473753684) and [Android](https://play.google.com/store/apps/details?id=com.anthropic.claude) for starting and monitoring tasks while away from your computer

### Integrations

* [Chrome](/docs/en/chrome): automate browser tasks with your logged-in sessions
* [Computer use](/docs/en/computer-use): let Claude open apps and control your screen on macOS
* [GitHub Actions](/docs/en/github-actions): run Claude in your GitHub CI pipeline
* [GitLab CI/CD](/docs/en/gitlab-ci-cd): run Claude in your GitLab CI pipeline
* [Code Review](/docs/en/code-review): automatic review on every pull request
* [Claude Tag](https://claude.com/docs/claude-tag): run `@Claude` as your organization's shared identity on Team and Enterprise plans

### Remote access

* [Remote Control](/docs/en/remote-control): start or drive a local session from your phone or browser
* [SSH sessions](/docs/en/desktop-ssh): run Claude Code on a remote machine from the desktop app
* [Channels](/docs/en/channels): push events from chat apps or your own servers into a session
* [Scheduling options](/docs/en/scheduled-tasks#compare-scheduling-options): run prompts on a recurring schedule