# PR Steward
Source: https://code.claude.com/docs/en/pr-steward

Let PR Steward push fixes to your GitHub pull requests for failing checks, merge conflicts, and review feedback

PR Steward is an agent that works on your team's open GitHub pull requests. It pushes commits to address review feedback, and attempts to fix failing checks and resolve merge conflicts. With it on, you can open a pull request and start your next change while PR Steward works on the failing checks, conflicts, and review comments that follow. It's in public beta on Team and Enterprise plans.

> [!TIP]
>
> To turn on PR Steward, follow [Set up PR Steward](/docs/en/pr-steward-setup), which requires an Owner role or the [Claude Ship Admin permission](/docs/en/claude-ship#delegate-claude-ship-administration) in your Claude organization.

PR Steward picks up a problem on GitHub, works on it in a cloud session, and reports back on the pull request:

![Diagram of PR Steward: a failing check, review comment, or merge conflict goes to PR Steward in a cloud session, and its commits and replies appear on GitHub.](https://mintcdn.com/claude-code/YB7cfQ3GGHWloF2k/images/pr-steward-flow.svg?fit=max\&auto=format\&n=YB7cfQ3GGHWloF2k\&q=85\&s=a5b5e575774aafae25ddc3ca868108a1)

To stop PR Steward on a pull request, remove the `claude-pr-steward-watching` label or [comment `@claude stop`](/docs/en/pr-steward-pull-requests#start-or-stop-pr-steward-on-one-pull-request).

PR Steward is designed not to approve or merge pull requests. Use branch protection to require the approvals you want before anything merges. See [Limits on approvals and merges](/docs/en/pr-steward-security#limits-on-approvals-and-merges).
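
One way to require approvals is GitHub's REST endpoint for updating branch protection. This minimal sketch builds that request without sending it. The organization, repository, branch, token, approval count, and `protection_request` helper are hypothetical, and turning on `enforce_admins` and `dismiss_stale_reviews` is an assumed policy, not a PR Steward requirement.

```python
import json
import urllib.parse
import urllib.request


def protection_request(owner, repo, branch, approvals, token):
    """Hypothetical helper: build, but don't send, a branch protection update."""
    body = {
        # None turns these two settings off; fill them in to keep yours.
        "required_status_checks": None,
        "restrictions": None,
        # Assumed policy: apply the rules to administrators too.
        "enforce_admins": True,
        "required_pull_request_reviews": {
            "required_approving_review_count": approvals,
            # Assumed policy: dismiss earlier approvals after a new push.
            "dismiss_stale_reviews": True,
        },
    }
    # Escape the branch name so it stays a single URL path segment.
    branch_segment = urllib.parse.quote(branch, safe="")
    url = (
        f"https://api.github.com/repos/{owner}/{repo}"
        f"/branches/{branch_segment}/protection"
    )
    return urllib.request.Request(
        url,
        data=json.dumps(body).encode("utf-8"),
        method="PUT",
        headers={
            "Accept": "application/vnd.github+json",
            "Authorization": f"Bearer {token}",
            "Content-Type": "application/json",
        },
    )


# Hypothetical values for illustration only.
request = protection_request("example-org", "example-repo", "main", 1, "TOKEN")
print(request.get_method(), request.full_url)
```

To send the request, pass it to `urllib.request.urlopen`. Because the update overwrites these settings on the branch, copy any existing status checks and restrictions into the body first.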

## What PR Steward does on a pull request

While PR Steward watches a pull request, the pull request carries the `claude-pr-steward-watching` label, and PR Steward pushes commits and replies to comments without asking first. See [what PR Steward adds to a pull request](/docs/en/pr-steward-pull-requests#what-pr-steward-adds-to-a-pull-request).
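
Because the label marks a watched pull request, a script can use it to find the branches that may receive new commits. This minimal sketch assumes pull request objects shaped like those in GitHub's REST API, each with a `number` and a list of `labels`. The `watched_pull_requests` helper and the sample data are hypothetical.

```python
WATCH_LABEL = "claude-pr-steward-watching"


def watched_pull_requests(pulls):
    """Hypothetical helper: return the numbers of pull requests with the label."""
    return [
        pr["number"]
        for pr in pulls
        if any(label["name"] == WATCH_LABEL for label in pr.get("labels", []))
    ]


# Hypothetical sample data, trimmed to the two fields the helper reads.
pulls = [
    {"number": 101, "labels": [{"name": WATCH_LABEL}, {"name": "bug"}]},
    {"number": 102, "labels": [{"name": "docs"}]},
    {"number": 103, "labels": []},
]
print(watched_pull_requests(pulls))  # [101]
```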

### When PR Steward starts

In a repository where PR Steward is set to **On**, it starts when you open a pull request, reopen one, or mark a draft as ready for review. It also starts at the next push to an open pull request that it hasn't started on before. On a bot's pull request, it starts automatically only [after a check fails](/docs/en/pr-steward-setup#when-pr-steward-starts-on-pull-requests-from-bots).

PR Steward skips drafts, pull requests from forks, and pull requests opened by someone without write access to the repository. It skips a bot's pull requests unless the repository is on github.com, is set to **On**, and [lists the bot](/docs/en/pr-steward-setup#run-pr-steward-on-pull-requests-from-bots). An Owner or Claude Ship admin can [change the repository's setting](/docs/en/pr-steward-setup#choose-when-pr-steward-starts-in-each-repository) so that PR Steward also works on drafts, or so that it normally starts only when someone asks it to.
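
The start and skip rules combine into a single decision, sketched here as a simplified model rather than PR Steward's actual logic. All class, field, function, and event names are hypothetical. The sketch covers a repository set to **On** or **On (including drafts)**.

```python
from dataclasses import dataclass

# Hypothetical event names for opening, reopening, and marking a draft ready.
START_EVENTS = {"opened", "reopened", "ready_for_review"}


@dataclass
class PullRequest:
    """Hypothetical summary of the facts that the rules depend on."""
    is_draft: bool = False
    from_fork: bool = False
    author_has_write: bool = True
    author_is_bot: bool = False
    bot_is_listed: bool = False
    on_github_com: bool = True
    started_before: bool = False


def starts_automatically(pr, event, include_drafts=False):
    """Return True if the simplified rules would start PR Steward."""
    if pr.from_fork:
        return False
    if pr.is_draft and not include_drafts:
        return False
    if pr.author_is_bot:
        # Bots need github.com, a listing, and a failed check.
        return pr.on_github_com and pr.bot_is_listed and event == "check_failed"
    # Pull requests opened by someone without write access are skipped.
    if not pr.author_has_write:
        return False
    if event == "push":
        # A push starts it only on a pull request it hasn't started on before.
        return not pr.started_before
    return event in START_EVENTS


print(starts_automatically(PullRequest(), "opened"))  # True
print(starts_automatically(PullRequest(is_draft=True), "opened"))  # False
```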

### What PR Steward fixes

PR Steward works on failing checks, merge conflicts, review feedback, and the Claude Approvals check:

* **A failing check**: attempts a fix when the cause is in code that the pull request touches
* **A merge conflict**: attempts to merge the base branch in and resolve the conflicts
* **A person's review comment**: attempts small, specific changes and replies to the comment. When the request is large or about the design, it can reply without pushing
* **A review bot's finding**: works on the findings that [Code Review](/docs/en/code-review) marks **Important**. For other bots, it works on lint findings and bugs
* **The [Claude Approvals](/docs/en/approvals) check**: works on anything the check is waiting for that a commit can fix, such as open Code Review findings. When the check is waiting for people's approvals, PR Steward leaves it alone. After PR Steward pushes, the check can [ask for approvals again](/docs/en/approvals-policy#earlier-approvals-after-a-new-push)
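
These five cases can be read as a triage table, sketched here to show which fact decides each outcome. The keys, action names, and `planned_action` helper are hypothetical. The sketch returns `not_listed` for cases the list doesn't cover.

```python
def planned_action(item):
    """Hypothetical model: map a problem on a pull request to an action."""
    kind = item["kind"]
    if kind == "failing_check":
        # The list covers only a cause in code that the pull request touches.
        return "attempt_fix" if item["cause_in_touched_code"] else "not_listed"
    if kind == "merge_conflict":
        return "merge_base_and_resolve"
    if kind == "human_comment":
        # Large or design requests can get a reply without a push.
        return "can_reply_without_pushing" if item["large_or_design"] else "change_and_reply"
    if kind == "bot_finding":
        if item["bot"] == "code_review":
            return "attempt_fix" if item["important"] else "not_listed"
        return "attempt_fix" if item["category"] in {"lint", "bug"} else "not_listed"
    if kind == "approvals_check":
        # Where the check waits for people's approvals, it is left alone.
        return "attempt_fix" if item["fixable_by_commit"] else "leave"
    raise ValueError(f"unknown kind: {kind}")


print(planned_action({"kind": "human_comment", "large_or_design": True}))  # can_reply_without_pushing
```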

### Stop or limit PR Steward

To stop PR Steward on one pull request, remove the `claude-pr-steward-watching` label or [comment `@claude stop`](/docs/en/pr-steward-pull-requests#start-or-stop-pr-steward-on-one-pull-request). To turn off or limit PR Steward on the pull requests that you open later, go to [**PR Steward**](https://claude.ai/settings/claude-code#pr-steward) in **Settings > Code** on claude.ai.
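
Both ways to stop PR Steward on one pull request can be scripted. This minimal sketch assumes the GitHub CLI (`gh`) is installed and signed in, and it builds the two commands without running them. The repository name, pull request number, and `stop_command` helper are hypothetical.

```python
import shlex

WATCH_LABEL = "claude-pr-steward-watching"


def stop_command(repo, number, how):
    """Hypothetical helper: return a gh command as an argument list."""
    if how == "label":
        # Remove the label that marks the pull request as watched.
        return ["gh", "pr", "edit", str(number), "--repo", repo,
                "--remove-label", WATCH_LABEL]
    if how == "comment":
        # Post the stop comment on the pull request.
        return ["gh", "pr", "comment", str(number), "--repo", repo,
                "--body", "@claude stop"]
    raise ValueError("how must be 'label' or 'comment'")


# Hypothetical repository and pull request number.
for how in ("label", "comment"):
    print(shlex.join(stop_command("example-org/example-repo", 123, how)))
```

To run a command, pass its list to `subprocess.run` with `check=True`. Either command is enough on its own.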

## Decide whether PR Steward fits your team

PR Steward is one of the [Claude Ship](/docs/en/claude-ship) agents, alongside Code Review and Claude Approvals. Before you turn it on, compare it with auto-fix and `/steward`, check that your organization qualifies, and see how it's billed.

### How PR Steward differs from auto-fix and /steward

[Auto-fix](/docs/en/claude-code-on-the-web#auto-fix-pull-requests) and the [`/steward` command](/docs/en/ship-command#start-a-watch-with-%2Fsteward) also work on failing checks and review comments. They run in your own sessions, act as you, and count against your own usage. PR Steward instead acts as the [Claude GitHub App](https://github.com/apps/claude) and bills your organization.

If you ask to auto-fix a pull request that PR Steward is watching, the request fails. See [Auto-fix is unavailable](/docs/en/pr-steward-troubleshooting#auto-fix-is-unavailable).

### Availability

PR Steward works with repositories on github.com or a connected [GitHub Enterprise Server](/docs/en/github-enterprise-server) instance on port 443. You need a Claude organization on a [Team or Enterprise plan](/docs/en/feature-availability#features-that-require-a-claude-subscription).

PR Steward isn't available to organizations with [Zero Data Retention](/docs/en/zero-data-retention) enabled, the [HIPAA configuration](/docs/en/hipaa-setup) applied, or customer-managed encryption keys.
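
The plan, host, and exclusion requirements can be collected into one checklist. This minimal sketch covers only the conditions named in this section, and the `availability_blockers` helper, its parameters, and its messages are hypothetical.

```python
def availability_blockers(plan, host, port=443, server_connected=False,
                          zero_data_retention=False, hipaa=False,
                          customer_managed_keys=False):
    """Hypothetical helper: list the requirements an organization doesn't meet."""
    blockers = []
    if plan not in {"team", "enterprise"}:
        blockers.append("needs a Team or Enterprise plan")
    # Assumption: any other host is a GitHub Enterprise Server instance.
    if host != "github.com" and not (server_connected and port == 443):
        blockers.append("needs a connected GitHub Enterprise Server on port 443")
    # Any one of these settings makes PR Steward unavailable.
    if zero_data_retention:
        blockers.append("Zero Data Retention is enabled")
    if hipaa:
        blockers.append("the HIPAA configuration is applied")
    if customer_managed_keys:
        blockers.append("customer-managed encryption keys are in use")
    return blockers


print(availability_blockers("team", "github.com"))  # []
```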

### What PR Steward costs

PR Steward's usage is billed by tokens to your organization's [usage credits](https://support.claude.com/en/articles/12429409-extra-usage-for-paid-claude-plans). It has no spend limit of its own until you [set one](/docs/en/pr-steward-setup#set-pr-steward’s-spend-limits), which requires an Owner role.

## Next steps

* [Set up PR Steward](/docs/en/pr-steward-setup)
* [Work with PR Steward](/docs/en/pr-steward-pull-requests) on your pull requests
* [What PR Steward can access](/docs/en/pr-steward-security)
* [Troubleshoot PR Steward](/docs/en/pr-steward-troubleshooting)