# Work with PR Steward on a pull request
Source: https://code.claude.com/docs/en/pr-steward-pull-requests

See what PR Steward adds to your GitHub pull request, give it instructions, start or stop it with a comment or a label, and limit what it does for you.

[PR Steward](/docs/en/pr-steward) is an agent that works on the GitHub pull requests that you open, in repositories where it's on. It pushes commits to address review feedback, and attempts to fix failing checks and resolve merge conflicts.

You can [tell it what to work on](#change-what-pr-steward-does) or [turn it off for yourself](#turn-off-or-limit-pr-steward-on-all-your-pull-requests). To stop it on one pull request, remove the `claude-pr-steward-watching` label, or comment `@claude stop`.

## What PR Steward adds to a pull request

On github.com, PR Steward posts its comments as `claude[bot]`, the account of the [Claude GitHub App](https://github.com/apps/claude).

PR Steward adds these labels, comments, and commits to a pull request:

![Diagram of what PR Steward leaves on a pull request: the claude-pr-steward-watching label while PR Steward watches, a comment headed Claude PR Steward when it first starts, progress comments before and after a piece of work, and ordinary commits on your branch by Claude.](https://mintcdn.com/claude-code/YB7cfQ3GGHWloF2k/images/pr-steward-pull-request.svg?fit=max\&auto=format\&n=YB7cfQ3GGHWloF2k\&q=85\&s=2c8616824d830b668e74be663f7b05bc)

This table shows when PR Steward adds each one:

| What PR Steward adds | When |
| :- | :- |
| The `claude-pr-steward-watching` label | While it watches the pull request |
| The `claude-pr-steward-is-working` label | While it works |
| A comment headed **Claude PR Steward** | When it first starts on the pull request |
| A progress comment | Before and after a piece of work |
| Commits whose author and committer are `Claude <noreply@anthropic.com>` | When it pushes a fix |

To [undo a push](#undo-a-fix-that-pr-steward-pushed), find the commits to revert in the progress comment after that push. If you [muted PR Steward's comments](#mute-pr-steward’s-comments), look for the fix in the pull request's commit list.
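
You can also look for these commits in a local checkout. This minimal sketch filters `git log` output for the author and committer identity in the table. The function names are hypothetical, and the sketch assumes that your base branch is `origin/main` and that you've pulled PR Steward's latest pushes.

```python
import subprocess

# The author and committer identity of PR Steward's commits.
STEWARD = "Claude <noreply@anthropic.com>"


def parse_steward_commits(log_output: str) -> list[tuple[str, str]]:
    """Hypothetical helper: keep (sha, subject) pairs that match STEWARD."""
    commits = []
    for line in log_output.splitlines():
        # Each line holds four tab-separated fields.
        sha, author, committer, subject = line.split("\t", 3)
        if author == STEWARD and committer == STEWARD:
            commits.append((sha, subject))
    return commits


def list_steward_commits(base: str = "origin/main") -> list[tuple[str, str]]:
    """Hypothetical helper. Assumption: the base branch is origin/main."""
    # %x09 is a tab. The fields are hash, author, committer, and subject.
    fmt = "%h%x09%an <%ae>%x09%cn <%ce>%x09%s"
    result = subprocess.run(
        ["git", "log", f"--format={fmt}", f"{base}..HEAD"],
        check=True,
        capture_output=True,
        text=True,
    )
    return parse_steward_commits(result.stdout)
```

The match relies only on the identity, so it can't tell PR Steward's commits apart from any other commit made with the same name and email.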

### Example of a fix for a failing check

In this example, you open a pull request in a repository where PR Steward starts by itself, and a test that covers the code you changed fails. Claude writes the progress comments, so their wording varies.

1. **PR Steward starts**: it adds the `claude-pr-steward-watching` label and posts a first comment. The emoji and the opening words change from one pull request to the next, and the rest reads like this:

   ```text wrap theme={null}
   🛠️ Claude PR Steward — On it. I'll chase down CI failures, work through review comments, and push fixes until it's green. Ask me anything in a comment and I'll answer or take action. I'll check for a steward skill at .claude/skills/steward/SKILL.md for any repo-specific behavior I should follow.

   Remove the claude-pr-steward-watching label any time to take over.

   React with 👍 or 👎 to provide feedback · Settings
   ```

2. **The test fails**: PR Steward adds the `claude-pr-steward-is-working` label and says what it plans to do:

   ```text wrap theme={null}
   The unit-tests check failed on test_parse_date. I'll find the cause and push a fix.

   – Claude PR steward · Settings
   ```

3. **PR Steward pushes a fix**: PR Steward can wait before it pushes, for example while other checks are still running, and says so in a comment. Then a commit by `Claude <noreply@anthropic.com>` appears on your branch. A second progress comment says what changed and how to undo it:

   ```text wrap theme={null}
   Pushed a1b2c3d: parse_date now accepts a date with no time zone, which is the case that test_parse_date covers. To undo it, revert a1b2c3d, or remove the claude-pr-steward-watching label to stop me entirely.

   – Claude PR steward · Settings
   ```

4. **The work ends**: PR Steward removes the `claude-pr-steward-is-working` label and continues to watch the pull request.
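
Because the labels change at each stage, a script can read them to tell what PR Steward is doing. This minimal sketch assumes JSON in the shape that the GitHub CLI prints for `gh pr view <number> --json labels`. The function name and the status strings are hypothetical.

```python
import json

WATCHING = "claude-pr-steward-watching"
WORKING = "claude-pr-steward-is-working"


def steward_status(labels_json: str) -> str:
    """Hypothetical helper: map a pull request's labels to a status string."""
    # Assumption: the input looks like {"labels": [{"name": "..."}, ...]}.
    names = {label["name"] for label in json.loads(labels_json)["labels"]}
    # Check the working label first, because both labels can be present.
    if WORKING in names:
        return "working"
    if WATCHING in names:
        return "watching"
    return "not watching"


sample = json.dumps({"labels": [{"name": WATCHING}, {"name": WORKING}]})
print(steward_status(sample))  # prints "working"
```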

## Change what PR Steward does

PR Steward starts from [default instructions](#default-instructions-for-pr-steward) on how to handle failing checks, review comments, and the base branch. You can change what it does for one pull request, for every pull request that you open, or for a whole repository:

* **For one pull request that you opened**: [start a comment with `@claude`](#give-pr-steward-instructions-in-a-comment) on that pull request
* **For every pull request that you open**: in your settings on claude.ai, [turn it off or limit it](#turn-off-or-limit-pr-steward-on-all-your-pull-requests), [choose what it works on](#choose-what-pr-steward-works-on), or [enter instructions](#save-pr-steward-instructions-for-every-pull-request-you-open)
* **For everyone's pull requests in a repository**: [save a file at `.claude/skills/steward/SKILL.md`](#save-pr-steward-instructions-for-everyone-in-a-repository) in that repository

### Default instructions for PR Steward

PR Steward's defaults are written as instructions to Claude, so they describe what PR Steward aims to do rather than fixed rules.

With no instructions from you, PR Steward follows defaults such as these:

| Work | By default |
| :- | :- |
| Failing checks | Fixes and pushes when the failure is in code that the pull request touches |
| Flaky checks | Re-runs a failed job once, if the job failed before any test ran or if it passed earlier on the same commit |
| Base branch | Merges the base branch into yours when there's a conflict. Can also merge it when your branch is behind |
| Lockfiles and generated files | Regenerates them |
| Small review requests, such as a rename or an added test | Pushes the change and resolves the thread |
| Large or design-level review requests | Replies, and doesn't push or resolve the thread, unless the reviewer says which change to make |
| Code Review's optional findings | Replies and resolves the thread. Doesn't push for these alone |
| Choice of approach | Picks one itself, and doesn't ask you which to take |

To change most of these defaults for everyone's pull requests in a repository, [save instructions at `.claude/skills/steward/SKILL.md`](#save-pr-steward-instructions-for-everyone-in-a-repository) in that repository.
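
The defaults for flaky checks and review requests can be sketched as decision rules. This is a simplified model of the table, not PR Steward's code: Claude judges each case, and every name here is hypothetical. The sketch assumes that a large request where the reviewer names the change gets the same handling as a small one.

```python
def should_rerun(reruns: int, failed_before_tests: bool, passed_earlier: bool) -> bool:
    """Hypothetical model of the flaky check default."""
    # Re-run only once, and only when the failure looks flaky.
    return reruns == 0 and (failed_before_tests or passed_earlier)


def review_actions(kind: str, reviewer_named_change: bool = False) -> set[str]:
    """Hypothetical model of the review defaults.

    kind is "small", "large", or "optional_finding" (illustrative names).
    """
    if kind == "small":
        return {"push", "resolve"}
    if kind == "large":
        # Assumption: a named change is handled like a small request.
        return {"push", "resolve"} if reviewer_named_change else {"reply"}
    if kind == "optional_finding":
        # An optional finding alone doesn't lead to a push.
        return {"reply", "resolve"}
    raise ValueError(f"unknown kind: {kind}")
```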

### Give PR Steward instructions in a comment

On a pull request that you opened, start a comment with `@claude` and say what you want.

This comment asks PR Steward to fix one kind of failure:

```text theme={null}
@claude only fix the lint failures. I'm still working on the tests.
```

### Turn off or limit PR Steward on all your pull requests

Go to [**PR Steward**](https://claude.ai/settings/claude-code#pr-steward) in **Settings > Code** on claude.ai and select how much PR Steward does on the pull requests that you open. To change the setting, you need a [connected GitHub account](/docs/en/web-quickstart#connect-github).

| Option | What PR Steward does on your pull requests |
| :- | :- |
| **Off** | Starts only when you add the `claude-pr-steward-watching` label or comment `@claude steward` yourself |
| **Only when tagged** | Starts only when you or a teammate with write access adds the `claude-pr-steward-watching` label or comments `@claude steward` |
| **Act on its own** | Starts on each [eligible pull request](/docs/en/pr-steward#when-pr-steward-starts), including in repositories that an Owner or [Claude Ship admin](/docs/en/claude-ship#delegate-claude-ship-administration) [set to **Manual**](/docs/en/pr-steward-setup#choose-when-pr-steward-starts-in-each-repository) |
| **Customize** | Follows each repository's own setting for when to start. You [choose what it works on](#choose-what-pr-steward-works-on) |

Until you choose an option, the settings page shows **Act on its own** as selected, but PR Steward follows each repository's own setting.

PR Steward reads your settings when it starts on a pull request, so a change takes effect the next time it starts.
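
The four options can be sketched as one start rule. This minimal model uses hypothetical names and covers only eligible pull requests that aren't drafts, in a repository where PR Steward is on.

```python
from typing import Optional


def steward_starts(
    option: Optional[str],
    tagged_by: Optional[str],
    repo_starts_by_itself: bool,
) -> bool:
    """Hypothetical model of when PR Steward starts on an eligible pull request.

    option is None until you choose one in your settings.
    tagged_by is "author", "teammate" (with write access), or None.
    """
    if option == "Off":
        return tagged_by == "author"
    tagged = tagged_by in ("author", "teammate")
    if option == "Only when tagged":
        return tagged
    if option == "Act on its own":
        # Starts even in a repository set to Manual.
        return True
    # Customize, or no choice yet: follow the repository's own setting.
    # In a Manual repository, a comment or the label starts it.
    return tagged or repo_starts_by_itself


# In a Manual repository, no choice yet differs from Act on its own.
print(steward_starts(None, None, False))  # prints False
print(steward_starts("Act on its own", None, False))  # prints True
```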

### Choose what PR Steward works on

Use the toggles in your settings to choose what PR Steward works on. A repository's `.claude/skills/steward/SKILL.md` can conflict with your choices, so check [which instructions take priority](#which-pr-steward-instructions-take-priority).

1. Go to [**PR Steward**](https://claude.ai/settings/claude-code#pr-steward) in **Settings > Code** on claude.ai
2. For **How much should Steward do on its own?**, select [**Customize**](#turn-off-or-limit-pr-steward-on-all-your-pull-requests)
3. Turn off the toggle for each thing that you don't want PR Steward to do. Each toggle is on until you turn it off:
   * **Failing CI and merge conflicts**
   * **Findings from Code Review and other review bots**
   * **Reviewer comments**
     * **Reply and resolve threads**, which needs **Reviewer comments** on
   * **Include your draft PRs**

With **Customize** selected, the settings look like this:

![PR Steward settings with Customize selected, showing switches for failing CI and merge conflicts, review bot findings, reviewer comments, replies to reviewers, and draft PRs, and a menu for updating from the base branch.](https://mintcdn.com/claude-code/UCPg5ZI_NTwXUI09/images/pr-steward-customize.png?fit=max\&auto=format\&n=UCPg5ZI_NTwXUI09\&q=85\&s=265e30ca53252702649e8a5d6982aabd)

> [!NOTE]
>
> **Customize** also changes when PR Steward starts: it follows each repository's own setting. If you had **Off** or **Only when tagged** selected before, it can then start by itself.

With the **Include your draft PRs** toggle on, PR Steward works on your drafts in repositories that an Owner set to include drafts. It also works on a draft in a repository that an Owner set to **Manual** when someone asks for it on that draft. To keep PR Steward from starting on your drafts in either case, turn the toggle off.

While the **Failing CI and merge conflicts** toggle is on, you can also choose when PR Steward merges the base branch into yours. Set **Update your branch from the base** to **When it falls behind**, **Only on conflicts**, or **Never**.
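
The draft setting can be sketched as one condition. The names are hypothetical.

```python
def works_on_draft(
    include_drafts: bool,
    repo_includes_drafts: bool,
    repo_is_manual: bool,
    asked_on_draft: bool,
) -> bool:
    """Hypothetical model of the Include your draft PRs toggle."""
    # With the toggle off, neither case below applies.
    if not include_drafts:
        return False
    return repo_includes_drafts or (repo_is_manual and asked_on_draft)
```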

### Mute PR Steward's comments

To get fewer comments from PR Steward while it keeps working, mute it. PR Steward then skips most comments that only report progress, such as its first comment and its comment after the pull request merges.

A muted PR Steward still replies in review threads, answers questions, and comments when something needs your attention.

You can mute PR Steward on one pull request or on every pull request that you open:

* **One pull request**: post `@claude steward mute` as the only text of a top-level comment. You need write access to the repository. PR Steward adds the `claude-pr-steward-muted` label, which you can also add yourself. To unmute, comment `@claude steward unmute` or remove the label.
* **Every pull request that you open**: go to [**PR Steward**](https://claude.ai/settings/claude-code#pr-steward) in **Settings > Code** on claude.ai and turn on the **Mute Steward's progress comments** switch. If you selected the **Off** option, [select another one](#turn-off-or-limit-pr-steward-on-all-your-pull-requests) to show the switch. PR Steward is muted from the next time it starts on a pull request, and stays muted after you comment `@claude steward unmute`.

### Save PR Steward instructions for every pull request you open

To give PR Steward the same instructions on every pull request that you open, go to [**PR Steward**](https://claude.ai/settings/claude-code#pr-steward) in **Settings > Code** on claude.ai.

Click **Edit** next to the **Instructions for Steward** setting, enter up to 1,000 characters, and click **Save changes**. If you selected the **Off** option, [select another one](#turn-off-or-limit-pr-steward-on-all-your-pull-requests) first to show the **Edit** button.

These instructions ask PR Steward to keep commits small and let you answer reviewers:

```text theme={null}
Keep commits small.
Don't reply to reviewers for me.
```

### Save PR Steward instructions for everyone in a repository

To set how PR Steward behaves for everyone in a repository, save a file at `.claude/skills/steward/SKILL.md` and merge it to the default branch.

This example tells PR Steward which work to take on, and how to handle one file and one flaky check:

```markdown theme={null}
---
name: steward
description: House rules for PR Steward in this repository
user-invocable: false
disable-model-invocation: true
---

- Work on failing checks, merge conflicts, and Important findings from Code Review.
- Leave comments from human reviewers to the author.
- Regenerate `package-lock.json` with `npm install`. Don't edit it directly.
- The `e2e-nightly` check is flaky. Re-run it once before you look for a cause.
```

To check that PR Steward follows the file:

1. Open a test pull request after the file reaches the default branch.
2. If the `claude-pr-steward-watching` label doesn't appear by itself, comment `@claude steward`.
3. Once the label is on, have a teammate leave a review comment.

The example leaves comments from human reviewers to the author, so PR Steward shouldn't push a fix for that review comment.

PR Steward also reads instructions from files such as `CLAUDE.md`, `.claude/CLAUDE.md`, `.claude/rules/`, and `AGENTS.md` at the repository's root. It reads them from the default branch.
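
To see which of these files are on the default branch, you can list that branch's tree instead of your working copy. This minimal sketch covers only the paths named on this page, which may not be the full list. The function names are hypothetical, and the sketch assumes that the default branch is `origin/main` and that you've fetched it.

```python
import subprocess

# Paths named on this page. Assumption: PR Steward may read others too.
EXACT_PATHS = {
    ".claude/skills/steward/SKILL.md",
    "CLAUDE.md",
    ".claude/CLAUDE.md",
    "AGENTS.md",
}
RULES_DIR = ".claude/rules/"


def pick_instruction_files(paths: list[str]) -> list[str]:
    """Hypothetical helper: keep paths that match the list above."""
    return sorted(p for p in paths if p in EXACT_PATHS or p.startswith(RULES_DIR))


def instruction_files_on(ref: str = "origin/main") -> list[str]:
    """Hypothetical helper. Assumption: the default branch is origin/main."""
    # --full-tree lists paths from the repository root, whatever the cwd is.
    result = subprocess.run(
        ["git", "ls-tree", "-r", "--full-tree", "--name-only", ref],
        check=True,
        capture_output=True,
        text=True,
    )
    return pick_instruction_files(result.stdout.splitlines())
```

If `.claude/skills/steward/SKILL.md` is missing from the result, the file hasn't reached that branch yet.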

> [!NOTE]
>
> The `/ship` and `/steward` commands in Claude Code read the same file. During a watch, Claude [follows the copy in your checkout](/docs/en/ship-command#save-instructions-for-watches-in-a-repository).

### Which PR Steward instructions take priority

Your settings, the repository's file, and your comments can disagree. PR Steward resolves conflicts this way:

* **Whether PR Steward starts**: [the option that you select](#turn-off-or-limit-pr-steward-on-all-your-pull-requests) and [**Include your draft PRs**](#choose-what-pr-steward-works-on) are checked before PR Steward reads any instructions
* **What PR Steward does after it starts**: where your own settings and the repository's [`.claude/skills/steward/SKILL.md`](#save-pr-steward-instructions-for-everyone-in-a-repository) disagree, the file applies. Your comments on a pull request override your own settings for that pull request. A comment that asks PR Steward to stop or hold off also overrides the file
* **Whether PR Steward is [muted](#mute-pr-steward’s-comments)**: if your **Mute Steward's progress comments** switch is on when PR Steward starts, it stays muted after you comment `@claude steward unmute`

## Start or stop PR Steward

Use a comment or a label to start or stop PR Steward on one pull request. To turn it off or limit it on every pull request that you open, [change your settings](#turn-off-or-limit-pr-steward-on-all-your-pull-requests).

### Start or stop PR Steward on one pull request

To stop PR Steward on a pull request, remove the `claude-pr-steward-watching` label, or comment `@claude stop`.

To start or stop PR Steward with a comment, put one of these commands at the start of a top-level comment on an open pull request:

| Comment | What it does |
| :- | :- |
| `@claude stop` | Stops PR Steward. Make the command the whole comment |
| `@claude steward stop` or `@claude unwatch` | Stops PR Steward |
| `@claude steward` | Starts PR Steward |
| `@claude babysit` or `@claude watch` | Other spellings of the start command |
| `@claude babysit stop` or `@claude watch stop` | Other spellings of the stop command |

After you post a stop command, PR Steward removes its labels and confirms in a comment.

PR Steward stays stopped when you push or comment later. To restart it, comment `@claude steward` or add the label again. If it doesn't start, see [PR Steward didn't start on a pull request](/docs/en/pr-steward-troubleshooting#pr-steward-didn’t-start-on-a-pull-request).
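
The start and stop commands can be sketched as a small classifier for a top-level comment. This is an illustration of the rules in this section, not PR Steward's parser. The function name is hypothetical.

```python
from typing import Optional

START_WORDS = {"steward", "babysit", "watch"}


def classify_comment(body: str) -> Optional[str]:
    """Hypothetical helper: return "start", "stop", or None."""
    text = body.strip()
    # This form counts only when it's the whole comment.
    if text == "@claude stop":
        return "stop"
    words = text.split()
    if len(words) < 2 or words[0] != "@claude":
        return None
    command = words[1]
    next_word = words[2] if len(words) > 2 else ""
    if command == "unwatch":
        return "stop"
    if command in START_WORDS:
        if next_word == "stop":
            return "stop"
        # Mute and unmute are separate commands, not starts.
        if command == "steward" and next_word in ("mute", "unmute"):
            return None
        return "start"
    return None


print(classify_comment("@claude watch stop"))  # prints "stop"
print(classify_comment("@claude stop editing the tests"))  # prints None
```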

### Undo a fix that PR Steward pushed

After you revert a fix, PR Steward can make the same fix again, so take these steps in order:

1. **Hold PR Steward back**: [stop it](#start-or-stop-pr-steward-on-one-pull-request).
2. **Revert the commits**: revert the commits by `Claude <noreply@anthropic.com>` that you want to undo.
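
These steps can be sketched as a list of shell commands. The sketch prints the commands and doesn't run them. It assumes that you use the GitHub CLI, have the pull request's branch checked out, and revert ordinary commits rather than merge commits. The function name and the pull request number are hypothetical.

```python
import shlex


def undo_commands(pr_number: int, shas_newest_first: list[str]) -> list[str]:
    """Hypothetical helper: build the commands to stop, then revert."""
    commands = [
        # Stop first, so PR Steward doesn't make the same fix again.
        ["gh", "pr", "comment", str(pr_number), "--body", "@claude stop"],
        # Bring in any commits that PR Steward pushed.
        ["git", "pull", "--ff-only"],
    ]
    # Assumption: none of these is a merge commit, which needs git revert -m.
    commands += [["git", "revert", "--no-edit", sha] for sha in shas_newest_first]
    commands.append(["git", "push"])
    return [shlex.join(command) for command in commands]


# 123 is a hypothetical pull request number.
for line in undo_commands(123, ["a1b2c3d"]):
    print(line)
```

Wait for PR Steward to confirm the stop in a comment before you run the `git` commands. Reverting the newest commit first tends to avoid conflicts when a later commit builds on an earlier one.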

### Keep PR Steward off a pull request from the start

Include this marker in the description when you open the pull request:

```html theme={null}
<!-- claude-pr-steward-disable -->
```

To start PR Steward on that pull request later, remove the marker first.
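
If a script writes your pull request descriptions, it can add or remove the marker for you. This minimal sketch uses hypothetical function names and assumes that the marker works anywhere in the description.

```python
MARKER = "<!-- claude-pr-steward-disable -->"


def add_marker(description: str) -> str:
    """Hypothetical helper: append the marker once."""
    if MARKER in description:
        return description
    # Assumption: the marker's position in the description doesn't matter.
    return f"{description.rstrip()}\n\n{MARKER}\n"


def remove_marker(description: str) -> str:
    """Hypothetical helper: drop the marker and trailing blank lines."""
    return description.replace(MARKER, "").rstrip() + "\n"


print(add_marker("Refactor the date parser."))
```

With the GitHub CLI, you could save the result to a file and pass it to `gh pr create --body-file` when you open the pull request, or to `gh pr edit --body-file` when you remove the marker. The marker is an HTML comment, so it doesn't show in the rendered description.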

### Who can start and stop PR Steward

To start or stop PR Steward, you need this access to the repository:

| Action | Who can do it |
| :- | :- |
| Start or stop PR Steward with a comment | A person with write access to the repository |
| Start PR Steward by adding the `claude-pr-steward-watching` label | A person with write access |
| Stop PR Steward by removing the label | Any person GitHub allows to remove labels |
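
The table can be sketched against GitHub's built-in repository roles for organizations. The function and action names are hypothetical. The sketch assumes that write access means the Write, Maintain, or Admin role, that the Triage role can also remove labels, and that the organization has no custom roles.

```python
# Assumption: built-in organization roles only, no custom roles.
WRITE_ROLES = {"write", "maintain", "admin"}
# Assumption: Triage can remove labels without write access.
LABEL_ROLES = WRITE_ROLES | {"triage"}


def can_do(action: str, role: str) -> bool:
    """Hypothetical model of the access table (illustrative action names)."""
    if action in ("comment_start", "comment_stop", "add_label"):
        return role in WRITE_ROLES
    if action == "remove_label":
        return role in LABEL_ROLES
    raise ValueError(f"unknown action: {action}")


print(can_do("remove_label", "triage"))  # prints True
print(can_do("add_label", "triage"))  # prints False
```

Under these assumptions, a person with the Triage role can stop PR Steward by removing the label but can't start it.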

## Related resources

* [PR Steward](/docs/en/pr-steward)
* [Troubleshoot PR Steward](/docs/en/pr-steward-troubleshooting)
* [What PR Steward can access](/docs/en/pr-steward-security)
* [Set up PR Steward](/docs/en/pr-steward-setup)