# What PR Steward can access
Source: https://code.claude.com/docs/en/pr-steward-security

Check which GitHub identity, permissions, and repositories PR Steward uses, where its sessions run, and what limits approvals and merges

[PR Steward](/docs/en/pr-steward) is an agent that works on your team's open GitHub pull requests. It acts on GitHub as the [Claude GitHub App](https://github.com/apps/claude) and works on each pull request in a [cloud session](/docs/en/claude-code-on-the-web). On GitHub Enterprise Server, it acts as [the app that your organization created](/docs/en/github-enterprise-server#admin-setup).

The access and limits here are those of a session in an Anthropic-hosted environment. For a self-hosted one, see [Run PR Steward in a self-hosted environment](/docs/en/pr-steward-setup#run-pr-steward-in-a-self-hosted-environment). For how session data is handled, see [Data usage](/docs/en/data-usage).

## PR Steward's identity and permissions

Check what a PR Steward session can reach on GitHub, then how the session itself is set up.

### PR Steward's GitHub access

When it acts on GitHub as its GitHub App, a PR Steward session uses the following repositories, permissions, and token:

| Topic | What PR Steward uses |
| :- | :- |
| Repositories | A session starts with the pull request's own repository, which it reads and writes. GitHub search on github.com can return results from other github.com repositories that your organization has added for PR Steward. A session can fetch public repositories on github.com |
| Permissions | Read and write on contents, pull requests, and issues. Your installation of the app can also grant read on checks and statuses and write on Actions. On github.com, your installation can grant write on workflows, which lets PR Steward push changes to workflow files. See the app's [permission list](/docs/en/github-actions#github-app-permissions) |
| Token | The app's token is kept outside the session's sandbox. By default, the session's `gh` and `git` requests go through Anthropic's service, which adds the token |
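
Because some permissions depend on your installation, it can help to compare what your installation grants against the table. The following minimal sketch assumes you already have the installation's `permissions` object, for example from GitHub's `GET /orgs/{org}/installations` endpoint, and that it uses GitHub's usual keys such as `pull_requests`. The `summarize` helper and the sample values are hypothetical.

```python
# Permissions that PR Steward uses, as listed in the table.
BASELINE = {"contents": "write", "pull_requests": "write", "issues": "write"}

# Permissions that an installation can also grant (workflows: github.com only).
OPTIONAL = {
    "checks": "read",
    "statuses": "read",
    "actions": "write",
    "workflows": "write",
}

# Assumption: a higher level includes the levels below it.
LEVELS = {"read": 1, "write": 2, "admin": 3}


def summarize(permissions):
    """Hypothetical helper: list missing baseline and granted optional permissions."""

    def granted(name, level):
        # A permission that isn't present counts as level 0.
        return LEVELS.get(permissions.get(name), 0) >= LEVELS[level]

    return {
        "missing": sorted(n for n, lvl in BASELINE.items() if not granted(n, lvl)),
        "optional": sorted(n for n, lvl in OPTIONAL.items() if granted(n, lvl)),
    }


# Hypothetical installation data.
sample = {
    "contents": "write",
    "pull_requests": "write",
    "issues": "write",
    "checks": "read",
    "workflows": "write",
}
print(summarize(sample))  # {'missing': [], 'optional': ['checks', 'workflows']}
```

If `workflows` appears under `optional`, PR Steward can push changes to workflow files.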

### PR Steward's session environment

The following table shows where a PR Steward session runs, how it handles permission prompts, and which comments and instruction files it reads:

| Topic | How a session works |
| :- | :- |
| Where the code runs | In a [cloud session](/docs/en/claude-code-on-the-web). See [the environment that PR Steward runs in](/docs/en/pr-steward-setup#choose-the-environment-pr-steward-runs-in) |
| Permission prompts | The session starts in [auto mode](/docs/en/permission-modes#eliminate-prompts-with-auto-mode), and requests for permission are denied |
| Comments | Anthropic's service sends a session the comments and reviews from the pull request's author, from people with write access to the repository, and from bots. When a session reads the pull request directly, it can also see what anyone else wrote there |
| Instruction files | PR Steward [reads them from the default branch](/docs/en/pr-steward-pull-requests#save-pr-steward-instructions-for-everyone-in-a-repository) |
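
The comment rule in the table can be modeled as a filter on who wrote each comment. This is an illustrative sketch, not the service's implementation. The `Comment` type, the `forwarded` function, and the logins are hypothetical.

```python
from dataclasses import dataclass


@dataclass(frozen=True)
class Comment:
    """Hypothetical model of a comment or review on a pull request."""

    login: str
    is_bot: bool
    body: str


def forwarded(comments, pr_author, writers):
    """Keep comments from the author, people with write access, and bots."""
    return [
        c for c in comments
        if c.login == pr_author or c.login in writers or c.is_bot
    ]


# Hypothetical pull request thread.
thread = [
    Comment("author", False, "Ready for review"),
    Comment("maintainer", False, "Please add a test"),
    Comment("ci-bot", True, "Lint failed"),
    Comment("outsider", False, "Drive-by suggestion"),
]

sent = forwarded(thread, pr_author="author", writers={"maintainer"})
print([c.login for c in sent])  # ['author', 'maintainer', 'ci-bot']
```

The filter covers only what the service sends. A session that reads the pull request directly sees the whole thread, including the comment from `outsider`.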

## Limits on approvals and merges

PR Steward is designed not to approve or merge pull requests. Use branch protection to require the approvals you want before anything merges.

In an Anthropic-hosted environment, Anthropic's service refuses some requests that a PR Steward session makes as its GitHub App, and leaves others to GitHub's branch rules.

### Requests that Anthropic's service refuses

Anthropic's service refuses these requests from a PR Steward session that acts as its GitHub App:

* Approving a pull request
* Changing branch protection, rulesets, or statuses, or writing check runs
* Deleting a branch
* Pushing tags
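
To show what these categories look like as requests, the following sketch maps them to GitHub REST API routes and to `git` ref updates. The mapping is an assumption for illustration: it isn't the service's rule set, and it ignores other routes such as the GraphQL API. Both function names are hypothetical.

```python
import re

REPO = r"/repos/[^/]+/[^/]+"
WRITES = {"POST", "PUT", "PATCH", "DELETE"}

# Assumed mapping from each refused category to (methods, path pattern).
REFUSED_ROUTES = [
    (WRITES, REPO + r"/branches/.+/protection(/.*)?"),  # branch protection
    (WRITES, REPO + r"/rulesets(/\d+)?"),               # rulesets
    (WRITES, REPO + r"/statuses/[0-9a-f]+"),            # commit statuses
    (WRITES, REPO + r"/check-runs(/.*)?"),              # check runs
    ({"DELETE"}, REPO + r"/git/refs/heads/.+"),         # branch deletion
]
REVIEW_ROUTE = REPO + r"/pulls/\d+/reviews(/\d+/events)?"


def is_refused_api(method, path, body=None):
    """Hypothetical check for a REST request."""
    # An approval is a review submitted with the APPROVE event.
    if method == "POST" and re.fullmatch(REVIEW_ROUTE, path):
        return (body or {}).get("event") == "APPROVE"
    return any(
        method in methods and re.fullmatch(pattern, path) is not None
        for methods, pattern in REFUSED_ROUTES
    )


def is_refused_push(ref, new_sha):
    """Hypothetical check for one ref update in a git push."""
    if ref.startswith("refs/tags/"):
        return True  # pushing a tag
    # Git represents a deletion as an update to the all-zero object ID.
    return ref.startswith("refs/heads/") and set(new_sha) == {"0"}


print(is_refused_api("POST", "/repos/o/r/pulls/1/reviews", {"event": "APPROVE"}))  # True
print(is_refused_api("POST", "/repos/o/r/pulls/1/reviews", {"event": "COMMENT"}))  # False
print(is_refused_push("refs/tags/v1", "a" * 40))  # True
```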

### Requests left to GitHub's branch rules

Anthropic's service allows requests such as the following. You control them with GitHub's branch rules, which apply only to the branches that have rules:

* **Merging, turning on auto-merge, and force-pushing**: before GitHub's branch rules apply, permission rules and auto mode's check both screen the commands that Claude runs
* **Pushing to a branch other than the pull request's**: a session can push to any branch in that repository that GitHub lets the Claude GitHub App push to
* **Dismissing a review**: to limit who can do it, use GitHub's branch rules, for example **Restrict who can dismiss pull request reviews** in a classic branch protection rule
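
As one way to limit review dismissal, the following sketch builds a request body that lets only named people and teams dismiss reviews under a classic branch protection rule. It assumes an organization-owned repository and GitHub's `dismissal_restrictions` field. The `dismissal_payload` helper and the team name are hypothetical.

```python
import json


def dismissal_payload(users, teams):
    """Hypothetical helper: allow only these users and teams to dismiss reviews."""
    if not users and not teams:
        raise ValueError("name at least one user or team")
    return json.dumps({
        "dismissal_restrictions": {
            "users": list(users),
            "teams": list(teams),
            "apps": [],  # no GitHub App is on the list
        }
    })


# "maintainers" is a hypothetical team slug.
payload = dismissal_payload(users=[], teams=["maintainers"])
print(payload)
```

An administrator could save the output to a file and send it with `gh api --method PATCH repos/OWNER/REPO/branches/BRANCH/protection/required_pull_request_reviews --input payload.json`, where the uppercase names are placeholders.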

Two checks run on a command that merges, turns on auto-merge, or force-pushes. First, permission rules deny the usual commands for these actions. Second, [auto mode's check](/docs/en/permission-modes#how-auto-mode-evaluates-actions) judges the commands that no rule matches. Because the rules match a command's text and the check is a model's judgment, a command that's written another way can pass both.
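
The following sketch shows why matching on text has limits. The patterns are hypothetical and use Python's `fnmatch` as a stand-in, so they aren't PR Steward's actual rules or rule syntax.

```python
from fnmatch import fnmatchcase

# Hypothetical deny patterns for the usual commands.
DENY_PATTERNS = ["gh pr merge*", "git push --force*", "git push -f*"]


def route(command):
    """Deny a command that matches a pattern, otherwise hand it to the second check."""
    if any(fnmatchcase(command, pattern) for pattern in DENY_PATTERNS):
        return "denied by rule"
    return "judged by auto mode"


print(route("git push --force origin fix"))  # denied by rule
# A leading "+" on a refspec also forces the update, but no pattern matches it.
print(route("git push origin +fix"))  # judged by auto mode
```

Both commands force-push the same branch, but only the first matches a pattern. GitHub's branch rules evaluate the push itself, so they don't depend on how the command is written.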

To have GitHub enforce reviews on what PR Steward pushes, [require reviews with branch rules](/docs/en/pr-steward-setup#require-reviews-with-branch-rules) and keep the Claude GitHub App off each ruleset's bypass list. In a classic branch protection rule, keep it off the **Allow specified actors to bypass required pull requests** list.
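
To verify both settings, you can inspect the JSON that GitHub's REST API returns for a ruleset and for a classic rule's required reviews. This minimal sketch assumes GitHub's `bypass_actors` and `bypass_pull_request_allowances` fields and the app slug `claude` from the app's URL. The app ID, the sample data, and both function names are hypothetical.

```python
APP_ID = 12345  # hypothetical: use your app's real ID
APP_SLUG = "claude"  # assumption: differs for an app your organization created


def ruleset_lets_app_bypass(ruleset, app_id):
    """Hypothetical check: is the app on the ruleset's bypass list?"""
    # Index directly so a response without the field fails instead of passing.
    return any(
        actor["actor_type"] == "Integration" and actor["actor_id"] == app_id
        for actor in ruleset["bypass_actors"]
    )


def classic_rule_lets_app_bypass(required_reviews, app_slug):
    """Hypothetical check: can the app bypass required pull requests?"""
    allowances = required_reviews.get("bypass_pull_request_allowances", {})
    return any(app["slug"] == app_slug for app in allowances.get("apps", []))


# Hypothetical responses, trimmed to the fields used here.
ruleset = {"bypass_actors": []}
required_reviews = {"bypass_pull_request_allowances": {"apps": [{"slug": "claude"}]}}

print(ruleset_lets_app_bypass(ruleset, APP_ID))  # False
print(classic_rule_lets_app_bypass(required_reviews, APP_SLUG))  # True
```

A result of `True` means the app can skip the review requirement, so remove it from that list.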

## Related resources

* [Set up PR Steward](/docs/en/pr-steward-setup)
* [PR Steward](/docs/en/pr-steward)
* [Data usage](/docs/en/data-usage)