# Set up PR Steward
Source: https://code.claude.com/docs/en/pr-steward-setup

Turn on PR Steward for your Claude organization: require reviews, add a repository, set spend limits, and choose when it starts and for which authors

To set up [PR Steward](/docs/en/pr-steward), turn it on for your Claude organization and then for each repository. You need an [Owner role](/docs/en/server-managed-settings#access-control) or the [Claude Ship Admin permission](/docs/en/claude-ship#delegate-claude-ship-administration).

Once it's on in a repository, PR Steward pushes commits to pull requests there to address review feedback, and attempts to fix failing checks and resolve merge conflicts. It starts by itself or when someone asks for it, [as you choose for each repository](#choose-when-pr-steward-starts-in-each-repository).

## Prerequisites

Check that your organization [qualifies for PR Steward](/docs/en/pr-steward#availability).

In your Claude organization, which you manage at [claude.ai](https://claude.ai/admin-settings), you need:

* An [Owner role](/docs/en/server-managed-settings#access-control) or the [Claude Ship Admin permission](/docs/en/claude-ship#delegate-claude-ship-administration)
* [Usage credits](https://support.claude.com/en/articles/12429409-extra-usage-for-paid-claude-plans), which pay for PR Steward's work
* The GitHub connector, turned on at [**Organization settings > Connectors**](https://claude.ai/admin-settings/connectors). With it on, people in your organization can [connect their GitHub accounts](/docs/en/web-quickstart#connect-github) to Claude

If you have only the Claude Ship Admin permission, ask an Owner to add usage credits and turn on the GitHub connector before you start. During setup, ask that Owner to set the [monthly spend limit](#set-pr-steward’s-spend-limits) and to choose a [build environment](#set-up-pr-steward’s-build-environment) if PR Steward needs one.

On GitHub, you need the following access, or help from someone who has it:

* Owner of the GitHub organization, to install the [Claude GitHub App](https://github.com/apps/claude) and [link it to your Claude organization](/docs/en/admin-setup#connected-github-accounts)
* Admin of the repository, to add branch rules. A private repository also needs a [paid GitHub plan](https://docs.github.com/en/get-started/learning-about-github/githubs-plans)
* Push access to each repository that you add, from the GitHub account that you connect to Claude

## Require reviews with branch rules

Add these rules in GitHub before you turn on PR Steward.

**1. Require an approval**

Add a ruleset that targets the default branch, with a rule that requires a pull request with at least one approval.

**2. Require a new approval after a push**

In that rule, dismiss stale approvals when new commits are pushed, or require approval of the most recent push.

**3. Check the ruleset's bypass list**

Keep the Claude GitHub App off the ruleset's bypass list. On GitHub Enterprise Server, that's [the app that your organization created](/docs/en/github-enterprise-server#admin-setup). If PR Steward runs in a [self-hosted environment](#run-pr-steward-in-a-self-hosted-environment), keep the runner's git identity off the list too.

**4. Protect other branches**

Add rules to any other branch that you want to protect from PR Steward's pushes. Block force pushes on the branches whose history you want to keep.

> [!NOTE]
>
> These reviews can count as the approval in step 1:
>
> * Claude's review, under a [Claude Approvals policy that lets Claude approve](/docs/en/approvals-github-rules#merges-without-human-review)
> * An approval from a session in a [self-hosted environment](#run-pr-steward-in-a-self-hosted-environment)
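
If you manage rulesets through GitHub's REST API, the steps above can be sketched as a request body. This is a minimal sketch for the default branch only. The ruleset name is hypothetical, and the field names follow GitHub's repository rulesets API, so check them against GitHub's current reference before you send the request.

```python
import json


def review_ruleset(name: str = "require-review") -> dict:
    """Build a ruleset request body. The default name is hypothetical."""
    return {
        "name": name,
        "target": "branch",
        "enforcement": "active",
        # Step 3: an empty bypass list, so neither the app nor a runner is on it.
        "bypass_actors": [],
        "conditions": {"ref_name": {"include": ["~DEFAULT_BRANCH"], "exclude": []}},
        "rules": [
            {
                "type": "pull_request",
                "parameters": {
                    # Step 1: at least one approval.
                    "required_approving_review_count": 1,
                    # Step 2: either of these two settings is enough.
                    "dismiss_stale_reviews_on_push": True,
                    "require_last_push_approval": True,
                    "require_code_owner_review": False,
                    "required_review_thread_resolution": False,
                },
            },
            # Step 4: block force pushes.
            {"type": "non_fast_forward"},
        ],
    }


if __name__ == "__main__":
    print(json.dumps(review_ruleset(), indent=2))
```

Save the output as `ruleset.json` and send it with `gh api --method POST repos/OWNER/REPO/rulesets --input ruleset.json`, replacing `OWNER/REPO`. To cover other branches, add their refs, such as `refs/heads/release`, to `include`.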

## Turn on PR Steward and add repositories

Start on [**Organization settings > Claude Ship**](https://claude.ai/admin-settings/claude-ship).

The **Repositories** table on that page lists each repository with its **Steward** setting:

![The Repositories table on the Claude Ship page, with an Add button and three repositories whose Steward setting is Manual, Off, and On. Each row has an Edit button.](https://mintcdn.com/claude-code/m8g1GCAfXOC2S2lu/images/pr-steward-setup-repositories.png?fit=max&auto=format&n=m8g1GCAfXOC2S2lu&q=85&s=260950e9b8090a8295c678097002de9c)

> [!WARNING]
>
> Adding a repository can start [Code Review](/docs/en/code-review-setup) there, which is billed.
>
> * **No repository is listed yet**: a dialog asks what Claude does on the repositories that you add, and **Code review** is selected by default. If you select **Steward** in the dialog, PR Steward turns on for the organization and those repositories before you've set a spend limit.
> * **Other repositories are already listed**: no dialog opens, and the new repository is set up for review at every push by default.
>
> To change that, [set when reviews run](/docs/en/code-review-setup#set-when-reviews-run) or [turn off Code Review](/docs/en/code-review-setup#turn-off-code-review-or-remove-a-repository) for the repository.

**1. Add a repository**

If the repository is already listed under **Repositories**, skip this step. Otherwise, click **Add**, connect your GitHub account if asked, and select the repository. If a dialog then asks what Claude does on it, click **Not now**, which keeps the repository listed.

**2. Set which authors PR Steward works for**

Under the **Steward** switch, use **Runs for** to set whose pull requests PR Steward works on. Select **All eligible authors**, or, to pilot with a few people, select **Listed users only** and enter their GitHub usernames.

If your repositories are on a GitHub Enterprise Server instance, enter the username that each person has on that instance. If a person also opens pull requests in your github.com repositories, enter both of their usernames.

**3. Turn on PR Steward for the organization**

Click the **Steward** switch, then click **Turn on**.

**4. Set PR Steward's monthly limit**

If you have only the Claude Ship Admin permission, ask an Owner to complete this step before you continue.

Go to [**Organization settings > Usage**](https://claude.ai/admin-settings/usage). Under **Services**, set the limit in the **PR Steward** row. PR Steward has no spend limit of its own until you set one.

**5. Turn on PR Steward for the repository**

On the **Claude Ship** page, click **Edit** beside the repository. Set **Steward** to [**Manual (@claude steward)**](#choose-when-pr-steward-starts-in-each-repository). Click **Change** beside **Steward spend cap** and enter the cap, in US dollars. See [how the cap works](#set-pr-steward’s-spend-limits).

**6. Test PR Steward**

Open a pull request from an account that has write access and that **Runs for** covers. Comment `@claude steward`. The `claude-pr-steward-watching` label appears. Unless you [muted PR Steward](/docs/en/pr-steward-pull-requests#mute-pr-steward’s-comments), a comment headed **Claude PR Steward** appears too.

If the label doesn't appear, see [Troubleshoot PR Steward](/docs/en/pr-steward-troubleshooting).
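
To run the test in step 6 from a terminal, you can post the comment and poll for the label. This is a sketch that assumes the GitHub CLI (`gh`) is installed and signed in as an account with write access. The function names, the number of attempts, and the delay are hypothetical, and don't reflect how long PR Steward takes to start.

```python
import json
import subprocess
import time

LABEL = "claude-pr-steward-watching"


def gh(*args: str) -> str:
    """Run the GitHub CLI and return its standard output."""
    result = subprocess.run(["gh", *args], check=True, capture_output=True, text=True)
    return result.stdout


def start_and_wait(repo: str, number: int, run=gh,
                   attempts: int = 10, delay: float = 30.0) -> bool:
    """Hypothetical helper: comment `@claude steward`, then poll for the label."""
    run("pr", "comment", str(number), "--repo", repo, "--body", "@claude steward")
    for _ in range(attempts):  # Assumed polling budget, adjust as needed.
        output = run("pr", "view", str(number), "--repo", repo, "--json", "labels")
        if any(label["name"] == LABEL for label in json.loads(output)["labels"]):
            return True
        time.sleep(delay)
    return False
```

Call it as `start_and_wait("OWNER/REPO", 123)` with your own repository and pull request number.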

## Roll out PR Steward to more pull requests

When PR Steward's fixes match what your reviewers would do, set the repository to **On**. For each repository that you add later, [require reviews](#require-reviews-with-branch-rules) there first. Then repeat these steps from [Turn on PR Steward and add repositories](#turn-on-pr-steward-and-add-repositories): add the repository, turn on PR Steward for it, and test PR Steward. You can turn on PR Steward in up to 256 repositories.

### Choose when PR Steward starts in each repository

On the **Claude Ship** page, click **Edit** beside a repository and open the **Steward** menu:

![The Steward menu in a repository's Edit dialog, listing Off, On, On (including drafts), and Manual (@claude steward), which is selected.](https://mintcdn.com/claude-code/m8g1GCAfXOC2S2lu/images/pr-steward-setup-edit-options-light.png?fit=max&auto=format&n=m8g1GCAfXOC2S2lu&q=85&s=2566eeee961b793ea64817c39f600b35)

Select when you want PR Steward to start:

| Option | When PR Steward starts |
| :- | :- |
| **Manual (@claude steward)** | When a person with write access comments `@claude steward` or adds the `claude-pr-steward-watching` label |
| **On** | When an [eligible pull request](/docs/en/pr-steward#when-pr-steward-starts) is opened, reopened, or marked ready for review. Also at the next push to an open one that it hasn't started on before. On a listed bot's pull request, only [after a check fails](#when-pr-steward-starts-on-pull-requests-from-bots) or when someone asks |
| **On (including drafts)** | The same as **On**, and on draft pull requests |
| **Off** | PR Steward doesn't start in the repository |

In a **Manual** repository, a comment or the label can start PR Steward on [a draft](/docs/en/pr-steward-pull-requests#choose-what-pr-steward-works-on). Neither starts it on the other pull requests that [PR Steward skips](/docs/en/pr-steward#when-pr-steward-starts).

If a developer selects [**Act on its own**](/docs/en/pr-steward-pull-requests#turn-off-or-limit-pr-steward-on-all-your-pull-requests), PR Steward also starts on their pull requests in a **Manual** repository.
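
The options above can be sketched as a rule for when PR Steward starts by itself on a person's pull request. This is a simplified model for reasoning about the settings, not PR Steward's code. The setting and event names are hypothetical, `eligible` stands for every eligibility check other than draft status, and the model leaves out **Act on its own**.

```python
# Hypothetical names for the events in the table.
START_EVENTS = {"opened", "reopened", "ready_for_review"}


def starts_by_itself(setting: str, event: str, *, eligible: bool,
                     draft: bool = False,
                     started_before: bool = False) -> bool:
    """Model automatic starts only, not comments or labels."""
    if setting not in {"on", "on_including_drafts"} or not eligible:
        return False
    if draft and setting != "on_including_drafts":
        return False
    if event == "push":
        # A push starts PR Steward only where it hasn't started before.
        return not started_before
    return event in START_EVENTS


print(starts_by_itself("on", "opened", eligible=True))              # True
print(starts_by_itself("on", "opened", eligible=True, draft=True))  # False
print(starts_by_itself("manual", "opened", eligible=True))          # False
```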

### Limit which authors PR Steward works for

To skip an author, add their GitHub username to **Excluded users**, under the **Steward** switch.

If someone listed under **Excluded users** or **Runs for** changes their GitHub username, add the new username to the same list. Until you do, PR Steward can start on an excluded person's pull requests, and doesn't start on a listed person's.
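
A small model shows why a rename has opposite effects on the two lists. It's a sketch with hypothetical usernames.

```python
from typing import Optional


def works_for(author: str, excluded: set[str],
              listed: Optional[set[str]] = None) -> bool:
    """Hypothetical model. `listed=None` means All eligible authors."""
    # PR Steward skips an author in Excluded users.
    if author in excluded:
        return False
    return listed is None or author in listed


# An excluded user renames `alice` to `alice-new`: the exclusion stops matching.
print(works_for("alice-new", excluded={"alice"}))            # True
# A listed user renames `bob` to `bob-new`: the listing stops matching.
print(works_for("bob-new", excluded=set(), listed={"bob"}))  # False
```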

## Run PR Steward on pull requests from bots

PR Steward can work on pull requests that another service's bot opens, such as dependency updates from `renovate[bot]` or `dependabot[bot]`. When a check fails on one of those pull requests, PR Steward can start by itself and attempt a fix. The repository has to be on github.com and list the bot in its `.claude/skills/steward/SKILL.md` file.

Before you list a bot, [add branch rules](#require-reviews-with-branch-rules), then [turn on PR Steward and add the repository](#turn-on-pr-steward-and-add-repositories).

### Decide which bots to trust and limit what PR Steward can reach

List a bot only if you trust its pull requests as much as those of a teammate with write access. For example, omit a bot whose pull requests carry outside contributors' commits, such as a mirror or import bot.

To reproduce a failing check, PR Steward checks out the pull request's branch and can run the repository's installs, builds, and tests. The updated dependency's code then runs [where PR Steward runs](/docs/en/pr-steward-security#pr-steward’s-session-environment). A failed check from a dependency scanner or another tool that blocks packages can start PR Steward too, so PR Steward might install a version that your CI refused.

Before you list a bot, check [when a fix can merge before a person reads it](#pull-requests-from-bots-with-auto-merge-on), and what a [PR Steward session](/docs/en/pr-steward-security) can reach:

* **Branches**: a session can push to [any branch in the repository that GitHub lets the Claude GitHub App push to](/docs/en/pr-steward-security#requests-left-to-github’s-branch-rules). [Add branch rules](#require-reviews-with-branch-rules) to the default branch and your release branches. Keep the app off their bypass lists, along with the git identity of any [self-hosted environment's runner](#run-pr-steward-in-a-self-hosted-environment)
* **Workflow files**: check whether your installation of the app [grants write on workflows](/docs/en/pr-steward-security#pr-steward’s-github-access), which lets PR Steward push changes to them. With that permission, a session can push a workflow file to a new branch, and GitHub Actions can run it there with your Actions secrets. Branch rules on the default branch and release branches don't apply to that branch
* **Environment and credentials**: limit PR Steward's [environment](#choose-the-environment-pr-steward-runs-in) and [credentials](#give-pr-steward-credentials-from-a-claude-tag-bundle) to what it needs to build and test your code. An environment's [setup script](/docs/en/cloud-environments#setup-scripts) can run on the pull request's branch before Claude Code launches. If it installs the repository's dependencies, the updated dependency's code can run before PR Steward starts work

### Check the GitHub Actions workflows that PR Steward triggers

PR Steward's pushes and the [labels](/docs/en/pr-steward-pull-requests#what-pr-steward-adds-to-a-pull-request) that it adds and removes can trigger your GitHub Actions workflows. Those workflows can then run the updated dependency.

Before you list Dependabot, check your Actions secrets and `GITHUB_TOKEN` permissions, because a workflow gets different access when PR Steward triggers it than when Dependabot does:

* **Dependabot triggers the run, or someone re-runs that run**: for most events, GitHub gives it a `GITHUB_TOKEN` that's read-only by default, and [Dependabot secrets in place of Actions secrets](https://docs.github.com/en/code-security/reference/supply-chain-security/troubleshoot-dependabot/dependabot-on-actions)
* **PR Steward's push or one of its labels triggers the run**: the run gets the same `GITHUB_TOKEN` permissions and Actions secrets as a run that a teammate triggers

If you skip a job for any listed bot with a condition on `github.actor`, such as `github.actor != 'dependabot[bot]'`, that job can run when PR Steward triggers the workflow. Check what that job can reach.
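
To find those jobs, you can search your workflow files for conditions that compare `github.actor` with a bot's login. This is a minimal sketch with a hypothetical function name. It matches only single-line `==` and `!=` comparisons, so it can miss conditions written in other ways, such as with `contains()`.

```python
import re
from pathlib import Path

# Matches, for example: github.actor != 'dependabot[bot]'
ACTOR_CHECK = re.compile(r"github\.actor\s*(==|!=)\s*'[^']+\[bot\]'")


def find_actor_checks(text: str) -> list[tuple[int, str]]:
    """Hypothetical helper: return (line number, line) for each match."""
    return [
        (number, line.strip())
        for number, line in enumerate(text.splitlines(), start=1)
        if ACTOR_CHECK.search(line)
    ]


if __name__ == "__main__":
    workflows = Path(".github/workflows")  # Run from the repository root.
    if workflows.is_dir():
        for path in sorted(workflows.glob("*.y*ml")):
            for number, line in find_actor_checks(path.read_text()):
                print(f"{path}:{number}: {line}")
```

On `pull_request` events, `github.event.pull_request.user.login` holds the pull request's author, whoever pushed. A condition on that value may fit better for a job that must not run on a bot's pull requests.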

### Turn on PR Steward for a bot

A repository can list up to 20 bots, which are other services' accounts whose logins end in `[bot]`. Omit `claude[bot]`, because PR Steward rejects the whole list if it includes that account. Steps 2 and 3 require the [Owner](/docs/en/server-managed-settings#access-control) role or the [Claude Ship Admin permission](/docs/en/claude-ship#delegate-claude-ship-administration).

To turn on PR Steward for a bot, list the bot, check your organization's settings, and test the result:

**1. List the bot in .claude/skills/steward/SKILL.md**

On the default branch, create `.claude/skills/steward/SKILL.md` if the repository has none, and add a `steward:` block to its front matter.

This example lists `renovate[bot]` and sets a [spending limit](#spending-limit-for-pull-requests-from-bots):

```markdown
---
name: steward
description: House rules for PR Steward in this repository
user-invocable: false
disable-model-invocation: true
steward:
  bot_authors: ["bot:renovate"]
  max_usd_per_pr: 10
---
```

The front matter has to start on the file's first line. Write each bot as `bot:` and its login without `[bot]`. If the file [already has front matter](/docs/en/pr-steward-pull-requests#save-pr-steward-instructions-for-everyone-in-a-repository), add only the `steward:` block.
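
To list several bots, you can generate the `steward:` block from their logins and check it against the limits on this page. This is a sketch with a hypothetical function name, and PR Steward may apply checks that it doesn't cover.

```python
import json

SUFFIX = "[bot]"


def steward_block(logins: list[str], max_usd_per_pr: int = 10) -> str:
    """Hypothetical helper: build the `steward:` front matter block."""
    if len(logins) > 20:
        raise ValueError("a repository can list up to 20 bots")
    if "claude[bot]" in logins:
        raise ValueError("claude[bot] makes PR Steward reject the whole list")
    if not all(login.endswith(SUFFIX) for login in logins):
        raise ValueError("bot logins end in [bot]")
    if not 5 <= max_usd_per_pr <= 50:
        raise ValueError("max_usd_per_pr takes a number from 5 to 50")
    # renovate[bot] becomes bot:renovate
    entries = ["bot:" + login[: -len(SUFFIX)] for login in logins]
    # A JSON array is also a valid YAML flow sequence.
    return (
        "steward:\n"
        f"  bot_authors: {json.dumps(entries)}\n"
        f"  max_usd_per_pr: {max_usd_per_pr}\n"
    )


print(steward_block(["renovate[bot]", "dependabot[bot]"]))
```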

**2. Set Steward to On for the repository**

Go to [**Organization settings > Claude Ship**](https://claude.ai/admin-settings/claude-ship) and click **Edit** beside the repository. To let PR Steward start on the bot's pull requests, by itself or when someone asks, set **Steward** to **On** or **On (including drafts)**. With either option, PR Steward also starts by itself on people's [eligible pull requests](/docs/en/pr-steward#when-pr-steward-starts).

**3. Check which authors PR Steward works for**

Close the **Edit** dialog. On the **Claude Ship** page, under the **Steward** switch, look at the **Runs for** setting. If it's **Listed users only**, add the bot's login, such as `renovate[bot]`, to the listed users.

**4. Test PR Steward on one of the bot's pull requests**

If the repository had no `steward:` block until now, wait up to an hour after it reaches the default branch. Then, from an account with write access, comment `@claude steward` on an open pull request from the bot that isn't a draft and has auto-merge off. The `claude-pr-steward-watching` label and a comment headed **Claude PR Steward** appear.

If the `claude-pr-steward-watching` label doesn't appear, see [PR Steward didn't start on a pull request from a bot](/docs/en/pr-steward-troubleshooting#pr-steward-didn’t-start-on-a-pull-request-from-a-bot).

### When PR Steward starts on pull requests from bots

On a listed bot's pull request, PR Steward starts by itself once a check fails or times out on the latest commit. The check has to fail or time out within 24 hours after the pull request is opened, reopened, marked ready for review, or pushed to.

PR Steward doesn't start by itself on some pull requests from a listed bot, for example:

* **A pull request that was already open when you turned on PR Steward for the bot**: PR Steward can start after the bot's next push. To start it sooner, comment `@claude steward`
* **A draft**: unless **Steward** is set to **On (including drafts)**, mark it ready for review. If its checks have already failed, also comment `@claude steward`
* **A pull request from `github-actions[bot]`**: comment `@claude steward`
* **A pull request with auto-merge on**: see [Pull requests from bots with auto-merge on](#pull-requests-from-bots-with-auto-merge-on)

For other causes, see [PR Steward didn't start on a pull request from a bot](/docs/en/pr-steward-troubleshooting#pr-steward-didn’t-start-on-a-pull-request-from-a-bot).
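
The rules in this section can be sketched as one check. This is a simplified model with hypothetical names, not PR Steward's code. It assumes that the bot is listed, that **Steward** is **On** or **On (including drafts)**, and that `last_event` is the latest open, reopen, ready-for-review, or push event since you turned on PR Steward for the bot.

```python
from datetime import datetime, timedelta
from typing import Optional

WINDOW = timedelta(hours=24)


def starts_on_bot_pr(author: str, last_event: datetime,
                     check_failed_at: Optional[datetime], *,
                     draft: bool = False, drafts_on: bool = False,
                     auto_merge: bool = False,
                     allow_auto_merge: bool = False) -> bool:
    """Hypothetical model of automatic starts on a listed bot's pull request."""
    if author == "github-actions[bot]":
        return False
    if draft and not drafts_on:
        return False
    if auto_merge and not allow_auto_merge:
        return False
    if check_failed_at is None:  # No check failed or timed out on the latest commit.
        return False
    # The failure has to land within 24 hours after the event, not before it.
    return timedelta(0) <= check_failed_at - last_event <= WINDOW


pushed = datetime(2026, 1, 5, 9, 0)
print(starts_on_bot_pr("renovate[bot]", pushed, pushed + timedelta(hours=1)))   # True
print(starts_on_bot_pr("renovate[bot]", pushed, pushed + timedelta(hours=30)))  # False
```

In this model, a check that failed before a draft was marked ready for review falls outside the window, which matches the advice to comment `@claude steward` in that case.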

### Spending limit for pull requests from bots

Each pull request from a listed bot has its own spending limit, which covers all of PR Steward's sessions on it. The limit is \$10 unless you set the `max_usd_per_pr` key, which takes a number from 5 to 50. A change to the key can take up to five minutes to apply, and reaches a pull request the next time PR Steward starts on it.

At the limit, PR Steward stops on that pull request and says so in a comment. Spend can pass the limit before PR Steward stops. A person with write access can start it again, with the full limit.

These costs and limits apply as well:

* **The repository's spend cap and your organization's limits**: see [Set PR Steward's spend limits](#set-pr-steward’s-spend-limits). Each session starts with the spend cap or what's left of the pull request's limit, whichever is lower
* **Code Review**: where [reviews run after every push](/docs/en/code-review-setup#set-when-reviews-run), a push from PR Steward can start a review, which has [its own cost](/docs/en/code-review-costs)
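
The amount that a session starts with can be sketched as the lower of the two values. The function name, the \$8 spend cap, and the amounts spent are hypothetical.

```python
def session_budget(spend_cap: float, spent_on_pr: float,
                   max_usd_per_pr: float = 10.0) -> float:
    """Hypothetical helper: US dollars that a new session starts with."""
    remaining = max_usd_per_pr - spent_on_pr
    return min(spend_cap, remaining)


# Hypothetical $8 spend cap with the default $10 limit.
print(session_budget(8.0, 0.0))   # 8.0, the spend cap is lower
print(session_budget(8.0, 4.0))   # 6.0, the remainder is lower
```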

### Pull requests from bots with auto-merge on

PR Steward doesn't start by itself on a listed bot's pull request that has GitHub's auto-merge on, because GitHub could merge the fix before anyone reads it. A person with write access can start it there with `@claude steward`.

To let PR Steward start by itself when auto-merge is on, add `allow_auto_merge: true` under `steward:` in `.claude/skills/steward/SKILL.md` on the default branch. If PR Steward skipped a pull request before you added the key, have the bot push to it again.
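
As a sketch, assuming the file lists `renovate[bot]` with a \$10 limit, the front matter with the key added might look like this:

```markdown
---
name: steward
description: House rules for PR Steward in this repository
user-invocable: false
disable-model-invocation: true
steward:
  # Example values: use your own bots and limit
  bot_authors: ["bot:renovate"]
  max_usd_per_pr: 10
  allow_auto_merge: true
---
```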

> [!WARNING]
>
> A fix from PR Steward can merge before any person reads it, for example:
>
> * You set `allow_auto_merge: true`
> * A person starts PR Steward on a pull request that has auto-merge on
> * Auto-merge is turned on after PR Steward starts
> * The bot merges its own pull requests
>
> Your [branch rules](#require-reviews-with-branch-rules) decide whether the fix needs a review first.

### Stop PR Steward on pull requests from bots

To stop PR Steward from starting on a bot's pull requests, remove the bot from the `bot_authors` list in `.claude/skills/steward/SKILL.md` on the default branch. The change can take up to five minutes to apply.

PR Steward keeps working on pull requests that already have the `claude-pr-steward-watching` label. To stop it on one of those pull requests, remove the label or [comment `@claude stop`](/docs/en/pr-steward-pull-requests#start-or-stop-pr-steward-on-one-pull-request).

## Control what PR Steward spends

Billing [continues while usage credits are turned off](/docs/en/claude-ship#how-each-claude-ship-agent-is-billed).

### See what PR Steward spent

To see a repository's estimated spend on PR Steward, open its **Edit** dialog. For your organization's estimated total over the last 30 days, go to [claude.ai/analytics/pr-steward](https://claude.ai/analytics/pr-steward).

### Set PR Steward's spend limits

Change the monthly limit in [**Organization settings > Usage**](https://claude.ai/admin-settings/usage), under **Services**, in the **PR Steward** row. The row appears after you first turn on PR Steward. Change a repository's spend cap or its [monthly spend limit](/docs/en/code-review-costs#set-a-monthly-spend-limit-for-a-repository) in the repository's **Edit** dialog. When PR Steward reaches a limit, look for its comment on the pull request:

* **PR Steward's monthly limit, or your organization's usage-credit limit**: PR Steward pauses. It picks up again at the next push or comment once usage credits are available to spend again
* **A repository's monthly spend limit**: PR Steward pauses on each pull request after a quiet period there. Until then it keeps working, including on new pushes and comments. In a [self-hosted environment](#run-pr-steward-in-a-self-hosted-environment), PR Steward stops instead, and a person with write access has to start it again. In both cases, spend can pass the limit first
* **The spend cap**: PR Steward stops on that pull request. Spend can pass the cap before PR Steward stops. A person with write access can start it again, with the full cap. When PR Steward works on a pull request for more than about a week, it can start a new [cloud session](/docs/en/claude-code-on-the-web), and the full cap then applies again
* **The limit for a bot's pull request**: see [Spending limit for pull requests from bots](#spending-limit-for-pull-requests-from-bots)

At a repository's monthly spend limit, PR Steward doesn't start on more pull requests there. After you raise the limit or the month's spend resets, a paused PR Steward picks up again at the next push or comment. Work that [promotional credits](/docs/en/claude-ship#how-each-claude-ship-agent-is-billed) cover continues past that limit.

With no usage credits left to spend, PR Steward doesn't start, and the **Claude Ship** page shows **Steward cannot start on pull requests**. Add usage credits or raise the limit on the **Usage** page.
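
The practical difference between the limits is whether PR Steward pauses, and so resumes at a later push or comment, or stops and needs a person to restart it. This sketch summarizes that difference with hypothetical limit names.

```python
def needs_manual_restart(limit: str, self_hosted: bool = False) -> bool:
    """Hypothetical model: True if PR Steward stops, False if it pauses."""
    if limit in {"steward_monthly", "usage_credits"}:
        return False  # Pauses, then resumes at the next push or comment.
    if limit == "repository_monthly":
        return self_hosted  # Stops only in a self-hosted environment.
    if limit in {"spend_cap", "bot_pull_request"}:
        return True  # Stops on that pull request.
    raise ValueError(f"unknown limit: {limit}")


print(needs_manual_restart("repository_monthly"))                    # False
print(needs_manual_restart("repository_monthly", self_hosted=True))  # True
```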

## Skip Code Review on PR Steward's pushes

To pay for fewer reviews, you can have [Code Review](/docs/en/code-review) skip PR Steward's pushes with the **Skip reviews of Steward's own pushes** switch. By default, each of those pushes can start a [billed review](/docs/en/code-review-costs#how-often-reviews-run).

> [!WARNING]
>
> If you skip these reviews, PR Steward's commits can merge unreviewed, because a required **Claude Code Review** check still passes. Before you skip them, [require an approval after each push with branch rules](#require-reviews-with-branch-rules). If you use [Claude Approvals](/docs/en/approvals), also check [whether your policy allows merges without human review](/docs/en/approvals-github-rules#merges-without-human-review).

With Code Review and PR Steward both on, go to [**Organization settings > Claude Ship**](https://claude.ai/admin-settings/claude-ship) and turn on the **Skip reviews of Steward's own pushes** switch in either place:

* **For the organization**: find it under the **Steward** switch.
* **For one repository**: click **Edit** beside the repository. Your choice for the repository overrides the organization's setting.

When Code Review skips one of PR Steward's pushes, the check run's title is **Code review skipped: PR Steward's own push**. To review the skipped commits, comment [`@claude review`](/docs/en/code-review-pull-requests#comment-commands).

### Reviews that can still run after PR Steward pushes

With the **Skip reviews of Steward's own pushes** switch on, a push from PR Steward can still start a billed review, for example:

* **A review is in progress**: PR Steward pushes while a review of the pull request is queued or running
* **Someone else's commit is unreviewed**: PR Steward pushes on top of a commit that someone else pushed and that Code Review hasn't finished reviewing
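
The two switches and these exceptions can be sketched together. This is a simplified model with hypothetical names. It assumes that reviews run at every push, and it covers only the two exceptions listed above.

```python
from typing import Optional


def review_can_run(org_skip: bool, repo_skip: Optional[bool] = None, *,
                   review_in_progress: bool = False,
                   unreviewed_commit: bool = False) -> bool:
    """Hypothetical model: can PR Steward's push start a billed review?"""
    # The repository's choice, if set, overrides the organization's setting.
    skip = org_skip if repo_skip is None else repo_skip
    return not skip or review_in_progress or unreviewed_commit


print(review_can_run(org_skip=True))                          # False
print(review_can_run(org_skip=True, repo_skip=False))         # True
print(review_can_run(org_skip=True, unreviewed_commit=True))  # True
```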

### Claude Approvals after Code Review skips PR Steward's push

If a condition in your Claude Approvals policy uses Code Review's result, Approvals can respond to a skipped review in several ways, for example:

* Count an earlier review's result, such as one that your policy's [`reuse`](/docs/en/approvals-policy#reuse) key keeps. The **Claude Approvals** check can then pass on commits that Code Review skipped.
* Start a billed review itself.
* Fail the **Claude Approvals** check. To give the policy a new result, comment `@claude review`.

## Set up PR Steward's build environment

Choose an environment for PR Steward when it needs extra setup, such as a setup script or environment variables, to build and test your code.

### Choose the environment PR Steward runs in

To add a setup script, environment variables, or different network access, use an [organization-shared environment](/docs/en/cloud-environments#organization-shared-environments). On the **Claude Ship** page, select a **Default environment** under **Where it runs**. To override it for one repository, click **Change** beside **Environment** in the **Edit** dialog.

With neither set, PR Steward can use your organization's [default environment](/docs/en/cloud-environments#the-default-environment). If that default is [self-hosted](#run-pr-steward-in-a-self-hosted-environment), select it or another environment for PR Steward under **Where it runs**. Until you do, pull requests can get a [comment that PR Steward hasn't started](/docs/en/pr-steward-troubleshooting#pr-steward-posted-a-comment-that-says-why). If your organization has no default, PR Steward runs in an Anthropic-hosted environment with no setup script and no environment variables.
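
The order in which these settings apply can be sketched as a fallback chain. This is a simplified model, and the function and environment names are hypothetical.

```python
from typing import Optional


def pick_environment(repo_env: Optional[str], steward_default: Optional[str],
                     org_default: Optional[str],
                     org_default_self_hosted: bool = False) -> Optional[str]:
    """Hypothetical model. None means PR Steward might not start."""
    if repo_env:  # Environment in the repository's Edit dialog
        return repo_env
    if steward_default:  # Default environment under Where it runs
        return steward_default
    if org_default:
        # A self-hosted default has to be selected under Where it runs first.
        return None if org_default_self_hosted else org_default
    return "anthropic-hosted"  # No setup script, no environment variables


print(pick_environment(None, "build-env", "org-env"))  # build-env
print(pick_environment(None, None, "org-env", True))   # None
```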

### Run PR Steward in a self-hosted environment

You can select a [self-hosted environment](/docs/en/self-hosted-environments) for PR Steward to run in. Its runners need Claude Code v2.1.317 or later.

> [!NOTE]
>
> From [February 16, 2027](/docs/en/auto-mode-classifier-billing#when-the-fallback-ends), your runners need Claude Code v2.1.345 or later to run PR Steward. Before that date, follow the steps in [Update runners for auto mode](/docs/en/self-hosted-environments-deploy#update-runners-for-auto-mode). To stay at or above PR Steward's minimum version, [upgrade your runners](/docs/en/self-hosted-environments-deploy#pin-the-version) as new Claude Code releases come out.
>
> If your runners set [`CLAUDE_CODE_AUTO_MODE_SERVER`](/docs/en/env-vars) to `0`, make sure that any proxy or gateway [passes auto mode's server review through](/docs/en/auto-mode-classifier-billing#make-the-session-eligible), then remove the variable. It's a temporary setting.
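
To check a runner against these minimums, compare version numbers part by part rather than as text. This is a sketch with hypothetical function names. It assumes that the version text, such as the output of `claude --version`, contains a `major.minor.patch` number, and it knows only the two minimums on this page.

```python
import re
from datetime import date


def minimum_version(today: date) -> tuple[int, int, int]:
    """The two minimums on this page. Later releases may raise them."""
    return (2, 1, 345) if today >= date(2027, 2, 16) else (2, 1, 317)


def runner_ok(version_text: str, today: date) -> bool:
    """Hypothetical helper: is the runner at or above the minimum?"""
    # Assumption: the text contains a major.minor.patch number.
    match = re.search(r"(\d+)\.(\d+)\.(\d+)", version_text)
    if match is None:
        raise ValueError("no version number found")
    # Tuples of integers compare part by part.
    return tuple(int(part) for part in match.groups()) >= minimum_version(today)


print(runner_ok("2.1.320", date(2027, 2, 15)))  # True
print(runner_ok("2.1.320", date(2027, 2, 16)))  # False
```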

The description of the [limits on approvals and merges](/docs/en/pr-steward-security#limits-on-approvals-and-merges) covers Anthropic-hosted sessions only. On a runner without [Anthropic-managed git](/docs/en/self-hosted-environments-deploy#use-the-anthropic-git-proxy), PR Steward pushes with the runner's own git credentials.

> [!WARNING]
>
> In a self-hosted environment, Claude can reach GitHub directly with [any GitHub credential that a session can read](/docs/en/self-hosted-environments-deploy#harden-your-deployment). Anthropic's service can't refuse an approval that's made that way. GitHub can count it toward the approvals that you require.

In a self-hosted environment, PR Steward doesn't load a `CLAUDE.md` or rules file from the runner or from the runner's checkout of the pull request. It doesn't load a [managed `CLAUDE.md`](/docs/en/memory#deploy-organization-wide-claude-md) either. Put the instructions that PR Steward should follow [on the repository's default branch](/docs/en/pr-steward-pull-requests#save-pr-steward-instructions-for-everyone-in-a-repository).

### Give PR Steward credentials from a Claude Tag bundle

To give PR Steward a credential, such as a login for a private package registry, keep it in a [Claude Tag bundle](https://claude.com/docs/claude-tag/concepts/glossary#bundle) and turn on the bundle for PR Steward. In a [self-hosted environment](#run-pr-steward-in-a-self-hosted-environment), PR Steward can use a bundle only through a [self-hosted Agent Proxy](/docs/en/self-hosted-agent-proxy). For PR Steward's pushes behind the Agent Proxy, see [Git and GitHub limits behind a self-hosted Agent Proxy](/docs/en/self-hosted-agent-proxy-deploy#git-and-github-limits-behind-a-self-hosted-agent-proxy).

To put a credential in a bundle, [set up Claude Tag](https://claude.com/docs/claude-tag/admins/setup-overview) and [create a bundle](https://claude.com/docs/claude-tag/admins/add-connections#create-a-bundle).

> [!WARNING]
>
> PR Steward works unattended and [reads pull request text that other people write](/docs/en/pr-steward-security#pr-steward’s-session-environment), which could steer how it uses a credential. [Limit each credential](https://claude.com/docs/claude-tag/admins/add-connections#limit-access-to-specific-resources) to the hosts and permissions that building and testing your code needs.

When you turn on a bundle for PR Steward, the switch covers every credential in it, for every pull request that PR Steward works on in your organization.

To turn on the bundle for PR Steward:

1. Go to [**Organization settings > Claude Tag**](https://claude.ai/admin-settings/claude-tag), select the **Bundles** tab, and open the bundle.
2. Under **Where it applies**, turn on the switch in the **PR Steward** row and click **Save changes**.

An install or a test in a PR Steward session can fail with a 403 that starts with this text:

```text
denied by policy: this host's bundle of logins and rules isn't turned on for PR Steward
```

If PR Steward needs that host to build or test your code, turn on the **PR Steward** switch for the bundle that holds the host's credential. Even a bundle with **Everywhere** turned on can need this, because the two switches are separate. If the bundle holds more than PR Steward needs, [create a bundle](https://claude.com/docs/claude-tag/admins/add-connections#create-a-bundle) with that credential alone, and turn on PR Steward for that one.

## Turn off PR Steward

You can turn off PR Steward to stop it from starting on more pull requests. After you do, it keeps working for a time on pull requests that already have the `claude-pr-steward-watching` label. If you turn it off for one author, that time can be about a week.

To stop PR Steward on labeled pull requests as well, first remove the label from the ones that the change covers.

Then turn off PR Steward on the **Claude Ship** page:

| To turn off PR Steward for | Do this |
| :- | :- |
| The organization | Click the **Steward** switch |
| One repository | Click **Edit** beside the repository and set **Steward** to **Off** |
| One author | Add their GitHub username to **Excluded users** |

If you turned off PR Steward first, you can still stop it by removing the labels afterward, unless your GitHub organization is linked to more than one Claude organization.
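
To remove the label from many pull requests at once, you can script the GitHub CLI. This is a sketch for one repository that assumes `gh` is installed and signed in as an account with write access. The function names and the 1,000 pull request limit are hypothetical.

```python
import json
import subprocess
from typing import Optional

LABEL = "claude-pr-steward-watching"


def gh(*args: str) -> str:
    """Run the GitHub CLI and return its standard output."""
    result = subprocess.run(["gh", *args], check=True, capture_output=True, text=True)
    return result.stdout


def remove_watching_labels(repo: str, author: Optional[str] = None,
                           run=gh) -> list[int]:
    """Hypothetical helper: unlabel open pull requests, return their numbers."""
    args = ["pr", "list", "--repo", repo, "--state", "open", "--label", LABEL,
            "--limit", "1000", "--json", "number"]  # Assumed upper bound
    if author:  # Narrow the change to one author's pull requests.
        args += ["--author", author]
    numbers = [pr["number"] for pr in json.loads(run(*args))]
    for number in numbers:
        run("pr", "edit", str(number), "--repo", repo, "--remove-label", LABEL)
    return numbers
```

Call `remove_watching_labels("OWNER/REPO")` for one repository, or pass `author` for one author. For the whole organization, call it once for each repository.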

## Next steps

* [Work with PR Steward](/docs/en/pr-steward-pull-requests)
* [What PR Steward can access](/docs/en/pr-steward-security)