# Troubleshoot PR Steward
Source: https://code.claude.com/docs/en/pr-steward-troubleshooting

Fix a PR Steward that didn't start, stopped, or paused on a GitHub pull request, and resolve the messages that you see while setting it up

When [PR Steward](/docs/en/pr-steward) doesn't do what you expect on a pull request, look for a comment from it first. If PR Steward posted one, [match the comment](#pr-steward-posted-a-comment-that-says-why). If it left nothing on the pull request, check [why it didn't start](#pr-steward-didn’t-start-on-a-pull-request).

## PR Steward didn't start on a pull request

Some causes leave no comment or label on the pull request, so check each of the following sections.

### PR Steward didn't respond to your comment

If you commented `@claude steward` on github.com and PR Steward didn't start, look at your comment:

| What you see | What to check |
| :- | :- |
| No 👀 reaction | You posted a new comment instead of editing an existing one, and you have write access to the repository |
| A 👀 reaction, but no `claude-pr-steward-watching` label afterward | The command is at the start of a top-level comment. If it is, check the other sections under [PR Steward didn't start on a pull request](#pr-steward-didn’t-start-on-a-pull-request) |
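
The checks in this table can be sketched as a small function that you fill in by hand. The function and its parameters are hypothetical, not a description of how PR Steward parses comments.

```python
COMMAND = "@claude steward"


def comment_problems(body, *, edited, top_level, has_write_access):
    """Hypothetical helper: list the checks that a trigger comment fails."""
    problems = []
    if edited:
        problems.append("command was added by editing an existing comment")
    if not has_write_access:
        problems.append("commenter lacks write access")
    if not top_level:
        problems.append("comment is not a top-level comment")
    # The command must be at the start of the comment.
    if not body.startswith(COMMAND):
        problems.append("command is not at the start of the comment")
    return problems


print(comment_problems("Thanks! @claude steward",
                       edited=False, top_level=True, has_write_access=True))
# ['command is not at the start of the comment']
```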

### Pull requests that PR Steward doesn't start on

Check whether your pull request is one that PR Steward skips:

| Cause | What to do |
| :- | :- |
| The pull request is a draft | Mark it ready for review. To have PR Steward work on drafts, see [**Include your draft PRs**](/docs/en/pr-steward-pull-requests#choose-what-pr-steward-works-on) |
| A bot opened the pull request | See [PR Steward didn't start on a pull request from a bot](#pr-steward-didn’t-start-on-a-pull-request-from-a-bot) |
| The pull request comes from a fork, or its author lacks write access to the repository | Fix failing checks and answer review comments yourself |
| The description contains `<!-- claude-pr-steward-disable -->` | Remove the marker from the description, then comment `@claude steward` |
| Another Claude session in your Claude organization is already watching the pull request, for example a cloud session with [auto-fix](/docs/en/claude-code-on-the-web#auto-fix-pull-requests) on | Turn off auto-fix in that session, then comment `@claude steward` again |
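
Most of these causes are visible in the pull request's data. This minimal sketch assumes that `pr` is the parsed JSON from GitHub's REST API, for example from `gh api repos/OWNER/REPO/pulls/NUMBER`, and that you look up the author's write access yourself. The `skip_reasons` helper and the sample values are hypothetical.

```python
DISABLE_MARKER = "<!-- claude-pr-steward-disable -->"


def skip_reasons(pr, author_has_write_access):
    """Hypothetical helper: list causes from the table that apply to `pr`."""
    reasons = []
    if pr["draft"]:
        reasons.append("draft")
    if pr["user"]["type"] == "Bot":
        reasons.append("opened by a bot")
    # GitHub can return null for head.repo, for example after a fork is deleted.
    head_repo = pr["head"]["repo"]
    base_name = pr["base"]["repo"]["full_name"]
    if head_repo is None or head_repo["full_name"] != base_name:
        reasons.append("from a fork")
    if not author_has_write_access:
        reasons.append("author lacks write access")
    # The body is null when the description is empty.
    if DISABLE_MARKER in (pr["body"] or ""):
        reasons.append("disable marker in description")
    return reasons


# Hypothetical pull request, trimmed to the fields used above.
sample_pr = {
    "draft": True,
    "user": {"type": "User"},
    "head": {"repo": {"full_name": "example/app"}},
    "base": {"repo": {"full_name": "example/app"}},
    "body": "Adds a test.\n" + DISABLE_MARKER,
}
print(skip_reasons(sample_pr, author_has_write_access=True))
# ['draft', 'disable marker in description']
```

The sketch doesn't detect another Claude session that is watching the pull request, and it doesn't account for settings that include drafts or list a bot.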

### A setting keeps PR Steward off

A setting can keep PR Steward from starting:

| Cause | What to do |
| :- | :- |
| The repository is [set to **Manual**](/docs/en/pr-steward-setup#choose-when-pr-steward-starts-in-each-repository), or [your own option](/docs/en/pr-steward-pull-requests#turn-off-or-limit-pr-steward-on-all-your-pull-requests) is **Off** or **Only when tagged** | If a person opened the pull request, comment `@claude steward` |
| The pull request is a teammate's, and their own option is **Off** | Ask them to comment `@claude steward` |
| PR Steward is off for the repository or for the author's GitHub account | Ask an [Owner](/docs/en/server-managed-settings#access-control) or [Claude Ship admin](/docs/en/claude-ship#delegate-claude-ship-administration) of your Claude organization to [add the repository](/docs/en/pr-steward-setup#turn-on-pr-steward-and-add-repositories) or to change [which authors PR Steward works for](/docs/en/pr-steward-setup#limit-which-authors-pr-steward-works-for) |

To confirm the last cause, have the author open their [PR Steward settings page](https://claude.ai/settings/claude-code#pr-steward). The page shows a banner when your organization has turned off PR Steward, or when the GitHub account that the author connected there is excluded.
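
More than one of these settings can apply to the same pull request. This sketch shows one way to pick the next step for a pull request that a person opened. The helper and its parameters are hypothetical, and it checks the organization's settings first.

```python
def next_step(*, covered_by_org, repo_setting, author_option, you_are_author):
    """Hypothetical helper: map the settings in the table to a next step."""
    # Organization settings come first: an Owner or Claude Ship admin changes them.
    if not covered_by_org:
        return "ask an Owner or Claude Ship admin"
    if author_option == "Off" and not you_are_author:
        return "ask the author to comment @claude steward"
    author_option_limits = author_option in ("Off", "Only when tagged")
    if repo_setting == "Manual" or author_option_limits:
        return "comment @claude steward"
    # No row in the table matches, so check the other sections.
    return None


print(next_step(covered_by_org=True, repo_setting="Manual",
                author_option="Off", you_are_author=False))
# ask the author to comment @claude steward
```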

### PR Steward didn't start on a pull request from a bot

On github.com, PR Steward works on pull requests from another service's bot only if the `steward:` block in the repository's `.claude/skills/steward/SKILL.md` file [lists the bot](/docs/en/pr-steward-setup#run-pr-steward-on-pull-requests-from-bots). On GitHub Enterprise Server, or if `claude[bot]` opened the pull request, fix failing checks yourself. If PR Steward left a comment, [look up that comment](#comments-pr-steward-posts-on-a-pull-request-from-a-bot).

If the bot is listed, check PR Steward's settings for these causes:

| Cause | What to do |
| :- | :- |
| The repository's **Steward** setting is **Manual** | Ask an [Owner](/docs/en/server-managed-settings#access-control) to [set it to **On**](/docs/en/pr-steward-setup#turn-on-pr-steward-for-a-bot), which also starts PR Steward on people's eligible pull requests. Then comment `@claude steward` from an account with write access |
| The **Runs for** setting is **Listed users only**, and the listed users don't include the bot's login | Ask an Owner to [add the login](/docs/en/pr-steward-setup#turn-on-pr-steward-for-a-bot), then comment `@claude steward` |
| The **Excluded users** list includes the bot's login | Ask an Owner to remove the bot's login from [**Excluded users**](/docs/en/pr-steward-setup#limit-which-authors-pr-steward-works-for), then comment `@claude steward` |
| The `steward:` block was added less than an hour ago to a repository that had none | Wait up to an hour, then comment `@claude steward` |
| PR Steward can't read the `steward:` block | [Fix the block](#comments-pr-steward-posts-on-a-pull-request-from-a-bot). PR Steward's comment about it may be on another pull request from a bot |
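
The first four causes in this table can be sketched as a checklist over values that you copy from the settings pages. The helper and its parameters are hypothetical. A bot's login ends in `[bot]`, as in `renovate[bot]`.

```python
from datetime import datetime, timedelta, timezone


def bot_blockers(login, *, steward, runs_for, listed_users, excluded_users,
                 first_block_added_at, now):
    """Hypothetical helper: list settings that can keep PR Steward off for a listed bot."""
    blockers = []
    if steward == "Manual":
        blockers.append("Steward is Manual")
    if runs_for == "Listed users only" and login not in listed_users:
        blockers.append("login is not in the listed users")
    if login in excluded_users:
        blockers.append("login is excluded")
    # The one-hour wait applies only to a repository's first steward: block.
    if now - first_block_added_at < timedelta(hours=1):
        blockers.append("steward: block is less than an hour old")
    return blockers


now = datetime(2025, 1, 15, 12, 0, tzinfo=timezone.utc)  # hypothetical time
print(bot_blockers(
    "renovate[bot]",
    steward="On",
    runs_for="Listed users only",
    listed_users={"example-user"},
    excluded_users=set(),
    first_block_added_at=now - timedelta(minutes=20),
    now=now,
))
# ['login is not in the listed users', 'steward: block is less than an hour old']
```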

If PR Steward didn't start by itself, also look at the pull request and its checks for these causes:

| Cause | What to do |
| :- | :- |
| The pull request was already open when you listed the bot or set the repository to **On**, and hasn't been pushed to, reopened, or marked ready for review since | Comment `@claude steward`, or have the bot push again to rerun the checks |
| No check failed in the [24 hours](/docs/en/pr-steward-setup#when-pr-steward-starts-on-pull-requests-from-bots) after the pull request was last opened, reopened, marked ready for review, or pushed to | Comment `@claude steward` |
| In a public repository, someone without write access may have started the failed check's run, or PR Steward couldn't read where the run came from. For example, the workflow runs on the `pull_request_target` or `workflow_run` event, or `github-actions[bot]` started the run | Comment `@claude steward` |
| The pull request has auto-merge on | See [Pull requests from bots with auto-merge on](/docs/en/pr-steward-setup#pull-requests-from-bots-with-auto-merge-on) |
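
The 24-hour window starts at the most recent of the listed events, so a new push starts a new window. This sketch shows that rule with a hypothetical helper and made-up times.

```python
from datetime import datetime, timedelta, timezone

WINDOW = timedelta(hours=24)


def failed_in_window(event_times, failure_times):
    """Hypothetical helper: did a check fail within 24 hours of the latest event?

    event_times holds when the pull request was opened, reopened,
    marked ready for review, or pushed to.
    """
    start = max(event_times)
    return any(start <= failed <= start + WINDOW for failed in failure_times)


opened = datetime(2025, 1, 1, 9, 0, tzinfo=timezone.utc)
late_failure = opened + timedelta(hours=30)

print(failed_in_window([opened], [late_failure]))  # False
# A push 10 hours after opening puts the same failure 20 hours into the new window.
print(failed_in_window([opened, opened + timedelta(hours=10)], [late_failure]))  # True
```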

### Many pull requests opened in a short time

If PR Steward started on many pull requests in your organization in a short time and hasn't started on yours, comment `@claude steward`. If the `claude-pr-steward-watching` label still doesn't appear, comment again later.
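
To watch for the label after you comment, you could poll the pull request's labels. This sketch assumes that the GitHub CLI (`gh`) is installed and signed in. The helper names, the number of attempts, and the delay are hypothetical.

```python
import json
import subprocess
import time

WATCHING_LABEL = "claude-pr-steward-watching"


def gh_labels(repo, number):
    """Hypothetical helper: read a pull request's label names with the GitHub CLI."""
    result = subprocess.run(
        ["gh", "pr", "view", str(number), "--repo", repo, "--json", "labels"],
        check=True, capture_output=True, text=True,
    )
    return [label["name"] for label in json.loads(result.stdout)["labels"]]


def wait_for_label(fetch_labels, attempts=5, delay_seconds=60, sleep=time.sleep):
    """Return True once the label appears, or False after the last attempt."""
    for attempt in range(attempts):
        if WATCHING_LABEL in fetch_labels():
            return True
        if attempt < attempts - 1:
            sleep(delay_seconds)
    return False


# Example with placeholder values:
# wait_for_label(lambda: gh_labels("OWNER/REPO", 123))
```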

## PR Steward posted a comment that says why

The following tables list comments PR Steward posts when it can't start, stops, or pauses, and what to do about each.

### Comments when PR Steward can't start

This table gives the next step for comments PR Steward posts when it doesn't start:

| Comment says | What to do |
| :- | :- |
| `PR Steward didn't start: only someone with write access` | Have a person with write access add the `claude-pr-steward-watching` label or comment `@claude steward` |
| `PR Steward hasn't started: your organization has no extra usage available` | Ask an Owner to add usage credits or raise the spend limit in [**Organization settings > Usage**](https://claude.ai/admin-settings/usage). After that, if you had asked PR Steward to start, ask again. Otherwise, it starts at the next push. On a bot's pull request, comment `@claude steward` instead |
| `PR Steward hasn't started: this repository has reached its monthly spend limit` | Ask an Owner to raise the [repository's monthly spend limit](/docs/en/code-review-costs#set-a-monthly-spend-limit-for-a-repository), or wait for the first of the month (UTC). Then comment `@claude steward` |
| `PR Steward hasn't started: billing for PR Steward isn't set up` | Ask an Owner or Claude Ship admin to pick a repository where PR Steward is on and [change its **Steward** setting](/docs/en/pr-steward-setup#choose-when-pr-steward-starts-in-each-repository) to a different option, but not **Off**. They can change it back straight away |
| `PR Steward hasn't started: your Claude organization hasn't picked where it runs yet` | Ask an Owner to [select an environment for PR Steward](/docs/en/pr-steward-setup#choose-the-environment-pr-steward-runs-in), then comment `@claude steward` |
| `PR Steward hasn't started: it can't use the environment that your Claude organization picked for it` | Ask an Owner to [select another environment for PR Steward](/docs/en/pr-steward-setup#choose-the-environment-pr-steward-runs-in), then comment `@claude steward` |
| `PR Steward hasn't started: the self-hosted runners it would run on need Claude Code 2.1.317 or newer` | Ask whoever runs your [self-hosted environment](/docs/en/pr-steward-setup#run-pr-steward-in-a-self-hosted-environment) to [update its runners](/docs/en/self-hosted-environments-deploy#pin-the-version), then comment `@claude steward` |
| `Claude PR Steward couldn't start, so it isn't watching this pull request` | Add the `claude-pr-steward-watching` label or comment `@claude steward` to try again |
| `Claude PR Steward couldn't start on this pull request because the setup script` | Ask someone who can edit the [environment that PR Steward runs in](/docs/en/pr-steward-setup#choose-the-environment-pr-steward-runs-in) to fix its setup script, then start PR Steward again |
| `this repository has PR Steward enabled in more than one Claude workspace` | Ask the Owners or Claude Ship admins to keep the repository in one Claude organization and remove it from the others |
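
Two rows in this table depend on values that you can work out yourself: the next first of the month in UTC, and whether a runner's version is 2.1.317 or newer. In this sketch, the helper names are hypothetical.

```python
from datetime import date, datetime, timedelta, timezone

MIN_RUNNER_VERSION = (2, 1, 317)


def next_reset(now):
    """Hypothetical helper: the date of the next first of the month in UTC."""
    now = now.astimezone(timezone.utc)
    year = now.year + now.month // 12  # December rolls over to the next year
    month = now.month % 12 + 1
    return date(year, month, 1)


def runner_is_new_enough(version):
    """Hypothetical helper: takes a purely numeric version such as 2.1.317."""
    return tuple(int(part) for part in version.split(".")) >= MIN_RUNNER_VERSION


# 20:00 on November 30 at UTC-8 is already December 1 in UTC.
local = datetime(2025, 11, 30, 20, 0, tzinfo=timezone(timedelta(hours=-8)))
print(next_reset(local).isoformat())   # 2026-01-01
print(runner_is_new_enough("2.1.99"))  # False
```

The version check compares numbers instead of strings because, as text, `"2.1.99"` sorts after `"2.1.317"`.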

### Comments PR Steward posts on a pull request from a bot

PR Steward posts these comments on pull requests that another service's bot opened:

| Comment says | What to do |
| :- | :- |
| `PR Steward didn't start: a bot opened this pull request` | [List the bot](/docs/en/pr-steward-setup#turn-on-pr-steward-for-a-bot) on the default branch, and ask an [Owner](/docs/en/server-managed-settings#access-control) to check that the repository's **Steward** setting is **On** or **On (including drafts)**. If the repository had no `steward:` block until now, wait up to an hour. Then comment `@claude steward` from an account with write access |
| `PR Steward can't read this repository's settings for bots` | Fix the `steward:` block in `.claude/skills/steward/SKILL.md` as the comment says. Also check that each bot is written in the form `bot:renovate`, that the `bot_authors` list has at most 20 bots and omits `bot:claude`, and that the block has no key other than `bot_authors`, `max_usd_per_pr`, and `allow_auto_merge` |
| `PR Steward didn't start: it pushes commits to a pull request's branch` | PR Steward can't tell from GitHub that the bot created the pull request's branch or pushed to it last. This comment can appear after a person pushes to the branch. If you want PR Steward to push to that branch as well, comment `@claude steward` |
| `PR Steward didn't start: this pull request has auto-merge on` | See [Pull requests from bots with auto-merge on](/docs/en/pr-steward-setup#pull-requests-from-bots-with-auto-merge-on) |
| `PR Steward didn't start: it doesn't start by itself on a pull request from github-actions[bot]` | To start PR Steward on that pull request, comment `@claude steward` |
| `Claude PR Steward: I've used up this repository's limit for a bot's pull request, so I've stopped.` | Finish the work yourself, or comment `@claude steward` to start again with the full [limit](/docs/en/pr-steward-setup#spending-limit-for-pull-requests-from-bots) |
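
The rules for the `steward:` block in this table can be sketched as a local check. It assumes that you already parsed the block into a dictionary, and the pattern checks that each bot is written as `bot:` and its login without `[bot]`, as in `bot:renovate`. The helper is hypothetical, so follow PR Steward's comment if the two disagree.

```python
import re

ALLOWED_KEYS = {"bot_authors", "max_usd_per_pr", "allow_auto_merge"}
MAX_BOTS = 20
# Each bot is written as bot: and its login without [bot].
BOT_FORM = re.compile(r"bot:(?!.*\[bot\]$).+")


def steward_block_problems(block):
    """Hypothetical helper: check a parsed steward: block against the listed rules."""
    problems = [f"unknown key: {key}" for key in sorted(set(block) - ALLOWED_KEYS)]
    bots = block.get("bot_authors", [])
    if not isinstance(bots, list):
        return problems + ["bot_authors is not a list"]
    if len(bots) > MAX_BOTS:
        problems.append(f"more than {MAX_BOTS} bots")
    for bot in bots:
        if bot == "bot:claude":
            problems.append("bot:claude is not allowed")
        elif not (isinstance(bot, str) and BOT_FORM.fullmatch(bot)):
            problems.append(f"wrong form: {bot}")
    return problems


# Hypothetical block with three mistakes.
block = {"bot_authors": ["renovate[bot]", "bot:claude"], "max_usd": 5}
print(steward_block_problems(block))
# ['unknown key: max_usd', 'wrong form: renovate[bot]', 'bot:claude is not allowed']
```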

### Comments when PR Steward stops or pauses

This table lists the opening words of the comments that PR Steward posts when it stops or pauses, what each comment means, and what to do:

| Comment says | What it means | What to do |
| :- | :- | :- |
| `PR Steward is paused on this pull request: this repository has reached its monthly spend limit` | PR Steward's spend reached the [repository's monthly spend limit](/docs/en/code-review-costs#set-a-monthly-spend-limit-for-a-repository) | Ask an Owner to raise the limit, or wait for the first of the month (UTC). Then push to the pull request or comment on it |
| `Claude PR Steward: I've stopped watching this pull request because this repository has reached its monthly spend limit` | PR Steward runs in a self-hosted environment, and its spend reached the [repository's monthly spend limit](/docs/en/code-review-costs#set-a-monthly-spend-limit-for-a-repository) | Ask an Owner to raise the limit, or wait for the first of the month (UTC). Then start PR Steward again as the comment says |
| `PR Steward is paused on this pull request` | Usage credits ran out while PR Steward was working, or billing setup is unfinished, as the comment says | Ask an Owner to add usage credits or raise the spend limit, or to finish billing setup as the comment describes. PR Steward picks up again at the next push or comment |
| `Claude PR Steward stopped watching this pull request: this session's spend reached the repository's PR Steward budget` | This session reached the [spend cap](/docs/en/pr-steward-setup#set-pr-steward’s-spend-limits) that's set for the repository | Finish the remaining work yourself, or add the `claude-pr-steward-watching` label again to start a new session |
| `Claude PR Steward stopped watching this pull request because several of its requests to the model were declined` | PR Steward stopped so that it wouldn't keep sending requests that were being declined | Finish the remaining work yourself, or start PR Steward again if the comment says how. A new session is [billed as usual](/docs/en/pr-steward#what-pr-steward-costs), and it can also stop if its requests keep being declined |
| `Claude PR Steward stopped watching this pull request because your organization's PR Steward settings no longer cover it` | An Owner or Claude Ship admin turned off PR Steward, or removed the repository or the author | Ask an Owner or Claude Ship admin to change the settings back. After they do, add the `claude-pr-steward-watching` label or comment `@claude steward` |
| `Claude PR Steward stopped watching this pull request because for <N> days no person has commented or reviewed here` | No person has commented or reviewed, and nobody but PR Steward has pushed, for the number of days that the comment gives | Add the `claude-pr-steward-watching` label or comment `@claude steward` |
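
One opening in this table is a prefix of another, so the longest match is the most specific row. This sketch sorts a comment into a row that way. The helper and the short labels are hypothetical, and it assumes that the comment starts with the exact text from the table.

```python
PAUSED = "PR Steward is paused on this pull request"
STOPPED = "Claude PR Steward stopped watching this pull request"

# Opening words from the table, some shortened, mapped to hypothetical labels.
OPENINGS = {
    PAUSED + ": this repository has reached its monthly spend limit": "monthly limit",
    "Claude PR Steward: I've stopped watching this pull request because this "
    "repository has reached its monthly spend limit": "monthly limit, self-hosted",
    PAUSED: "usage credits or billing",
    STOPPED + ": this session's spend reached": "session spend cap",
    STOPPED + " because several of its requests": "declined requests",
    STOPPED + " because your organization's PR Steward settings": "settings changed",
    STOPPED + " because for ": "inactivity",  # stops before the day count, which varies
}


def classify(comment):
    """Hypothetical helper: return the label of the longest matching opening."""
    matches = [opening for opening in OPENINGS if comment.startswith(opening)]
    return OPENINGS[max(matches, key=len)] if matches else None


print(classify(PAUSED + ": this repository has reached its monthly spend limit."))
# monthly limit
```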

## Auto-fix is unavailable

In a repository where PR Steward works on your pull requests, the **Auto-fix** toggle on a cloud session is unavailable. If you ask to auto-fix a pull request that PR Steward is watching, the request fails. At claude.ai/code, the message is `PR Steward is already watching this PR.` To use [auto-fix](/docs/en/claude-code-on-the-web#auto-fix-pull-requests) in that repository, turn PR Steward off for yourself:

* **Later pull requests**: set [your own PR Steward option](/docs/en/pr-steward-pull-requests#turn-off-or-limit-pr-steward-on-all-your-pull-requests) to **Off**, which covers your pull requests in every repository
* **A pull request that PR Steward is already watching**: also [stop PR Steward there](/docs/en/pr-steward-pull-requests#start-or-stop-pr-steward-on-one-pull-request)

## Messages while you set up PR Steward

While you [set up PR Steward](/docs/en/pr-steward-setup), you might see these messages on the [**Claude Ship**](https://claude.ai/admin-settings/claude-ship) page:

| What you see | What to do |
| :- | :- |
| **The GitHub connector is not enabled for your organization.** | Turn on the connector at [**Organization settings > Connectors**](https://claude.ai/admin-settings/connectors) |
| A repository is missing from the list of repositories when you click **Add** | Go to [**Organization settings > Git providers**](https://claude.ai/admin-settings/source-control), install the [Claude GitHub App](https://github.com/apps/claude) on your GitHub organization, and include the repository |
| A message that says your GitHub account "cannot push to that repository", or that adding the repository "needs write access" | Connect a GitHub account that can push to the repository, or ask an Owner or Claude Ship admin who can push to make the change |
| `PR Steward can't be enabled right now: billing setup is temporarily unavailable` | Try again in a few minutes |
| **PR Steward isn’t available for your organization.** | Check the [requirements](/docs/en/pr-steward#availability). If [**Runs for**](/docs/en/pr-steward-setup#turn-on-pr-steward-and-add-repositories) is **Listed users only**, add a username |
| **PR Steward is on but not watching any repositories yet.** | [Turn on PR Steward for a repository](/docs/en/pr-steward-setup#turn-on-pr-steward-and-add-repositories) |
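
For the messages about push or write access, you can ask GitHub what your account can do in the repository. This sketch assumes that the GitHub CLI (`gh`) is signed in as the same GitHub account that you connected to Claude, and it reads `permissions.push` from GitHub's REST API response. The helper names are hypothetical.

```python
import json
import subprocess


def can_push(repo_data):
    """Hypothetical helper: read push access from a repository API response."""
    # Treat a missing permissions object as no access.
    return bool(repo_data.get("permissions", {}).get("push"))


def fetch_repo(full_name):
    """Hypothetical helper: fetch repository data as the signed-in gh account."""
    result = subprocess.run(
        ["gh", "api", f"repos/{full_name}"],
        check=True, capture_output=True, text=True,
    )
    return json.loads(result.stdout)


# Example with a placeholder repository:
# print(can_push(fetch_repo("OWNER/REPO")))
print(can_push({"permissions": {"pull": True, "push": False}}))  # False
```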

## Related resources

* [Work with PR Steward on a pull request](/docs/en/pr-steward-pull-requests)
* [Set up PR Steward](/docs/en/pr-steward-setup)
* [PR Steward](/docs/en/pr-steward)