# How Claude Code uses prompt caching
Source: https://code.claude.com/docs/en/prompt-caching

See why a model switch triggers a slow uncached turn in Claude Code, what `/compact` costs, and how to check your prompt cache hit rate.

Prompt caching makes Claude Code faster and more cost-efficient. Without caching, the API would reprocess your full history on every turn. With caching, it reuses what it already processed, bills the re-read at the [cached token rate](https://platform.claude.com/docs/en/about-claude/pricing), and fully processes only what changed.

Claude Code handles prompt caching for you, unless you [disable it](#disable-prompt-caching). It is still useful to know how prompt caching works, because some actions invalidate the cache and make the next response slower and more expensive while it rebuilds. This page covers which actions those are, why some settings wait for a restart to apply, and how to check cache performance when usage looks high.

## How the cache is organized

Each time you send a message in Claude Code, it makes a new API request. The model doesn't remember anything between requests, so it reads the full context each time. That context is the system prompt, your project context, every prior message and tool result, and your new message.

The API caches by matching the start of each request, called the prefix, against content it recently processed. On a normal turn, the prefix is the entire previous request and only the latest exchange is new. The match is exact, so a change anywhere in the prefix recomputes everything after it. There is no per-file or per-segment caching. See [how prompt caching works](https://platform.claude.com/docs/en/build-with-claude/prompt-caching#how-prompt-caching-works) in the API reference for the underlying mechanism.

![Four turns shown as growing horizontal bars. Each turn's request contains everything from the previous turn plus the latest exchange appended at the end. On turns two and three, the unchanged prefix is read from cache and only the new exchange is processed. On turn four, the system prompt changed, so the prefix no longer matches and the entire request is reprocessed and written.](https://mintcdn.com/claude-code/YB7cfQ3GGHWloF2k/images/prompt-caching-prefix.svg?fit=max\&auto=format\&n=YB7cfQ3GGHWloF2k\&q=85\&s=b7de545451b03b61b1164dc1f8749e81)
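
The four turns in the figure can be sketched as a comparison of two lists. This toy model assumes a request is a list of text blocks and that only the previous request is cached. The function name and block contents are hypothetical.

```python
def split_request(previous: list[str], current: list[str]) -> tuple[int, int]:
    """Hypothetical helper: return (blocks read from cache, blocks processed fresh)."""
    matched = 0
    for old, new in zip(previous, current):
        if old != new:
            break  # The match is exact, so nothing after the first difference is reused.
        matched += 1
    return matched, len(current) - matched


turn1 = ["system v1", "exchange 1"]
turn2 = turn1 + ["exchange 2"]
turn3 = turn2 + ["exchange 3"]
# Turn four changes the first block and keeps the earlier exchanges identical.
turn4 = ["system v2"] + turn3[1:] + ["exchange 4"]

print(split_request(turn1, turn2))  # (2, 1)
print(split_request(turn2, turn3))  # (3, 1)
print(split_request(turn3, turn4))  # (0, 5)
```

On turn four the three earlier exchanges are unchanged, but they are still reprocessed because they follow a block that differs.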

To get the most out of prefix matching, Claude Code orders each request so content that rarely changes between turns comes first:

| Layer | Content | Changes when |
| - | - | - |
| System prompt | Core instructions, tool definitions | The set of loaded tool definitions changes |
| Project context | CLAUDE.md, auto memory, unscoped rules | Session starts, or after `/clear` or `/compact` |
| Conversation | Your messages, Claude's responses, tool results | Every turn |

An addition to the conversation layer leaves the system prompt and project context cached. A change to the system prompt invalidates everything, because all later content now sits behind a different prefix. The third column gives common triggers rather than an exhaustive list, and the sections below cover the full set.

The prefix-match rule explains most of the behaviors on this page. [Plan mode](/docs/en/permission-modes#analyze-before-you-edit-with-plan-mode) and [skill loading](/docs/en/skills#skill-content-lifecycle), for example, append their instructions as conversation messages, so the cached prefix stays intact.

Two settings don't appear in the layer table but still affect what stays cached:

* **Model**: each model has its own cache. Switching models recomputes the entire request even when the content is identical. See [Switching models](#switching-models) below.
* **Effort level**: on most models, each effort level has its own cache, so changing effort mid-session recomputes the entire request. See [Changing effort level](#changing-effort-level) for the models that keep the cache.
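
One way to picture both settings is as part of the cache lookup key. This is a minimal sketch, assuming a model on which each effort level has its own cache. The class, model names, and key layout are hypothetical.

```python
class ToyCache:
    """Hypothetical cache whose key includes model and effort (an assumed layout)."""

    def __init__(self) -> None:
        self._entries: set[tuple[str, str, str]] = set()

    def request(self, model: str, effort: str, prefix: str) -> bool:
        """Return True on a hit, and store the entry for later requests."""
        key = (model, effort, prefix)
        hit = key in self._entries
        self._entries.add(key)
        return hit


cache = ToyCache()
print(cache.request("model-a", "high", "same history"))  # False: first write
print(cache.request("model-a", "high", "same history"))  # True: nothing changed
print(cache.request("model-b", "high", "same history"))  # False: model switch
print(cache.request("model-a", "low", "same history"))   # False: effort change
```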

> [!TIP]
>
> Pick your model and effort level at the top of a session, then save `/compact` for natural breaks between tasks. The fewer changes you make mid-task, the higher your cache hit rate.

### Where the cache lives

Caching happens server-side, in whichever infrastructure serves your model. Where that is depends on how you authenticate:

* **API key, Claude subscription, or [Claude Platform on AWS](/docs/en/claude-platform-on-aws)**: the cache lives in Anthropic's infrastructure, accessed through the [Claude API](https://platform.claude.com/docs)
* **Amazon Bedrock or Google Cloud's Agent Platform**: the cache lives in your cloud provider's serving infrastructure
* **Microsoft Foundry**: depends on the deployment's [hosting option](https://platform.claude.com/docs/en/build-with-claude/claude-in-microsoft-foundry#hosting-options). "Hosted on Azure" deployments are served on Azure infrastructure; "Hosted on Anthropic" deployments are served on Anthropic's infrastructure
* **Custom `ANTHROPIC_BASE_URL` or [LLM gateway](/docs/en/llm-gateway)**: the cache lives wherever your requests are forwarded, and whether caching works depends on the gateway

Claude Code also appends system context mid-conversation, such as file-change notices. It marks that block for caching on every provider and connection unless you set [`CLAUDE_CODE_DISABLE_EXPERIMENTAL_BETAS`](/docs/en/llm-gateway-protocol#disable-pre-release-capabilities), in which case the block is sent uncached.

At the provider's own endpoint, Amazon Bedrock and its [Mantle endpoint](/docs/en/amazon-bedrock#use-the-mantle-endpoint), Google Cloud's Agent Platform, and Microsoft Foundry cache the block the same way the Claude API does.

When your requests pass through an [LLM gateway](/docs/en/llm-gateway), a custom `ANTHROPIC_BASE_URL`, or a cloud provider base-URL override such as [`ANTHROPIC_BEDROCK_BASE_URL`](/docs/en/env-vars), what stays cached depends on how the gateway handles the [`cache_control` markers](https://platform.claude.com/docs/en/build-with-claude/prompt-caching#explicit-cache-breakpoints) Claude Code sends:

* **Forwards them unchanged**: the block and your conversation cache the same as at the provider's own endpoint.
* **Rejects the marked request with a `400` error naming `cache_control`**: Claude Code re-sends the request with the marker moved off the block and onto your last conversation message, and keeps it there until Claude Code exits. The block bills as uncached input; your conversation stays cached.
* **Removes the markers while returning success**: your entire conversation history bills as uncached input on every turn. A gateway that converts block-form system content to a plain string drops the marker the same way.
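
To see how a gateway can drop markers without returning an error, you can count them before and after its transformation. This sketch uses a simplified request body, not the one Claude Code sends. The marker placement and the helper functions are hypothetical.

```python
import copy

MARKER = {"type": "ephemeral"}

# Simplified request; the marker placement here is an assumption.
request = {
    "system": [{"type": "text", "text": "Core instructions", "cache_control": MARKER}],
    "messages": [
        {
            "role": "user",
            "content": [{"type": "text", "text": "Hello", "cache_control": MARKER}],
        }
    ],
}


def count_markers(node) -> int:
    """Hypothetical helper: count cache_control keys anywhere in the body."""
    if isinstance(node, dict):
        return int("cache_control" in node) + sum(count_markers(v) for v in node.values())
    if isinstance(node, list):
        return sum(count_markers(item) for item in node)
    return 0


def flatten_system(body: dict) -> dict:
    """Hypothetical gateway step: join system blocks into one plain string."""
    out = copy.deepcopy(body)
    # A string has nowhere to carry cache_control, so that marker is lost.
    out["system"] = "\n".join(block["text"] for block in body["system"])
    return out


print(count_markers(request))                  # 2
print(count_markers(flatten_system(request)))  # 1
```

If a gateway's outbound count is lower than its inbound count, it isn't forwarding the markers unchanged.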

For what each provider stores and processes, see [data usage](/docs/en/data-usage). Wherever the cache lives, entries expire after a period of inactivity, and [Cache lifetime](#cache-lifetime) below covers the TTL and how to extend it.

## Actions that invalidate the cache

These actions can cause the next request to miss part or all of the cache. You see a one-time slower, more expensive turn, after which the new prefix is cached. Most of them are avoidable mid-task once you know they have a cost. A model switch can feel free until you notice the slower turn that follows.

* [Switching models](#switching-models)
* [Changing effort level](#changing-effort-level)
* [Turning on fast mode](#turning-on-fast-mode)
* [Connecting or removing an MCP server](#connecting-or-removing-an-mcp-server)
* [Enabling or disabling a plugin](#enabling-or-disabling-a-plugin)
* [Denying an entire tool](#denying-an-entire-tool)
* [Compacting the conversation](#compacting-the-conversation)
* [Accumulating many images](#accumulating-many-images)
* [Upgrading Claude Code](#upgrading-claude-code)

### Switching models

Each model has its own cache. Switching with [`/model`](/docs/en/model-config#setting-your-model) means the next request reads the entire conversation history with no cache hits, even though the content is identical.

When you run `/model` at the terminal, Claude Code asks you to confirm only while the cache is [still warm](#cache-lifetime) and the new model didn't produce the last response.

You can also require this confirmation or skip it with a [PreModelSwitch hook](/docs/en/hooks#premodelswitch-decision-control).

These features also switch models, so the next request starts a fresh cache:

* **[`opusplan`](/docs/en/model-config#opusplan-model-setting)**: can switch between Opus and Sonnet when you toggle plan mode
* **[Automatic model fallback](/docs/en/model-config#automatic-model-fallback)**: moves your session to a fallback model after a flagged request

#### Skills and commands that set a model

When a skill or command's [`model` value applies](/docs/en/skills#frontmatter-reference) and differs from the session's current model, that turn is a model switch. The next request reads the entire conversation history with no cache hits. The session model resumes on your next prompt. With `context: fork`, the value goes to a [subagent](/docs/en/skills#run-skills-in-a-subagent) with [its own cache](#subagents-and-the-cache) instead.

### Changing effort level

On most models, changing the [effort level](/docs/en/model-config#adjust-effort-level) mid-session means the next request reads the entire conversation history with no cache hits. While the cache is still warm, Claude Code asks you to confirm the change first.

#### Models that keep cached context when effort changes

On Fable 5.1 and later, Opus 5.5 and later, Sonnet 5.5 and later, and Haiku 5.5, your setup decides whether an effort change keeps the cache:

* **An API key or a Claude subscription**: by default, the cache stays intact and Claude Code [applies the new level](/docs/en/model-config#when-a-new-effort-level-starts) without asking
* **Amazon Bedrock, Google Cloud's Agent Platform, or a [Claude apps gateway](/docs/en/claude-apps-gateway)**: keeping the cache requires Claude Code v2.1.347 or later
* **You set [`CLAUDE_CODE_DISABLE_EXPERIMENTAL_BETAS`](/docs/en/llm-gateway-protocol#disable-pre-release-capabilities), or your organization has a HIPAA configuration**: the next request has no cache hits
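
These cases can be read as one decision function. This sketch assumes the last case overrides the first two. The function, its parameters, and the access labels are hypothetical.

```python
def effort_change_keeps_cache(
    listed_model: bool,
    access: str,
    version: tuple[int, int, int],
    betas_disabled: bool = False,
    hipaa: bool = False,
) -> bool:
    """Hypothetical summary of when an effort change leaves the cache intact."""
    if not listed_model:
        return False  # Other models keep a separate cache per effort level.
    if betas_disabled or hipaa:
        return False  # Assumed to take priority over the access type.
    if access in {"api_key", "subscription"}:
        return True
    if access in {"bedrock", "agent_platform", "apps_gateway"}:
        return version >= (2, 1, 347)  # Tuples compare element by element.
    raise ValueError(f"setup not covered by this sketch: {access}")


print(effort_change_keeps_cache(True, "subscription", (2, 1, 300)))  # True
print(effort_change_keeps_cache(True, "bedrock", (2, 1, 300)))       # False
print(effort_change_keeps_cache(True, "bedrock", (2, 1, 347)))       # True
```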

### Turning on fast mode

[Fast mode](/docs/en/fast-mode) and standard speed keep separate caches, so after you turn fast mode on or off, the next request can't use what the other speed cached. The first time you turn fast mode on in a conversation, the whole conversation so far is billed as a [cache write](https://platform.claude.com/docs/en/about-claude/pricing#prompt-caching) at [fast mode pricing](/docs/en/fast-mode#understand-the-cost-tradeoff). To keep that cost small, turn it on at the start of a session.

* If you turn it on while Claude is working, that turn finishes at standard speed, and the charge applies to your next turn's first request.
* If running `/fast` also [switches your model](/docs/en/fast-mode#toggle-fast-mode), that [model switch](#switching-models) starts a fresh cache by itself, beginning with the next request in the running turn.

After each later toggle, the next request processes as uncached input any part of the conversation that the new speed's cache doesn't hold. Speed changes that Claude Code makes on its own count as toggles too, such as the [fallback to standard speed](/docs/en/fast-mode#handle-rate-limits) after a rate limit and the later return to fast mode.
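
A rough simulation shows why the first toggle costs more than later ones. It assumes the conversation only grows and that neither cache expires. The token counts and the function name are hypothetical.

```python
def simulate(turns: list[tuple[str, int]]) -> list[tuple[int, int]]:
    """Hypothetical model: return (tokens read from cache, uncached tokens) per turn."""
    cached = {"standard": 0, "fast": 0}  # Each speed tracks its own cached prefix.
    results = []
    for speed, total_tokens in turns:
        read = min(cached[speed], total_tokens)
        results.append((read, total_tokens - read))
        cached[speed] = total_tokens  # Assumption: entries never expire here.
    return results


turns = [
    ("standard", 50_000),
    ("standard", 52_000),
    ("fast", 54_000),      # First fast turn: nothing is cached at this speed.
    ("fast", 60_000),
    ("standard", 62_000),  # Back to standard: only the gap since 52,000 is uncached.
]
for row in simulate(turns):
    print(row)
```

In this run the first fast turn processes all 54,000 tokens uncached, while the switch back to standard speed processes only 10,000.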

### Connecting or removing an MCP server

Tool definitions sit in the system prompt layer, so the cache is invalidated when the set of tool definitions in the request changes between turns. Toggling the [advisor tool](/docs/en/advisor) is an exception: its definition sits after the cache breakpoint, so enabling or disabling `/advisor` keeps the cached prefix intact. Whether an [MCP server](/docs/en/mcp) change invalidates the cache depends on whether [tool search](/docs/en/mcp#scale-with-mcp-tool-search) defers the session's MCP tools, which is the default on supported models:

* **Tools deferred**: Claude Code keeps the tool list from the conversation's first request for the whole conversation, so a server connecting or disconnecting mid-session doesn't disturb anything already cached. A server that finishes connecting after the first request supplies its tools as deferred definitions that Claude loads on demand.
* **Tools loaded upfront**: adding a definition invalidates the cache, and so does removing one on purpose. This applies when tool search is [off or unavailable](/docs/en/mcp#configure-tool-search), such as on Google Cloud's Agent Platform models earlier than Opus 4.5, Sonnet 4.5, and Haiku 4.5.

Without tool search, whether a mid-session server change invalidates the cache depends on what changed. For each change, this table gives whether the cache is kept and what happens to the tool definitions in the next request.

| Mid-session change | Cache | Tool definitions in the next request |
| - | - | - |
| A server connects, or a [dynamic tool update](/docs/en/mcp#dynamic-tool-updates) adds tools | Invalidated | The new definitions are added |
| A server drops out with no action on your part, such as a stdio server's process exiting | Kept | The server's definitions stay unchanged |
| A remote server [reconnects automatically](/docs/en/mcp#automatic-reconnection) after its connection drops | Kept, unless a request sent while the server reconnects adds the `WaitForMcpServers` tool, which invalidates the cache once | The server's definitions stay unchanged. A request sent while the server reconnects can add `WaitForMcpServers` when the conversation hasn't listed it yet, and the tool then stays listed for the rest of the conversation |
| You remove a tool on purpose, such as with a [deny rule](#denying-an-entire-tool) or by disabling its server in `/mcp` | Invalidated | The definition is removed |
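
Every row in the table follows one rule: the cache is kept when the set of definitions is unchanged. This sketch models that rule for tools loaded upfront. The event names, tool names, and function are hypothetical, and the `reconnecting` event assumes a request goes out during the reconnect and lists `WaitForMcpServers`.

```python
def apply_event(tools: frozenset, event: str, names: frozenset = frozenset()) -> frozenset:
    """Hypothetical model of the definitions in the next request."""
    if event == "added":
        return tools | names
    if event == "removed":
        return tools - names
    if event == "dropped":
        return tools  # An unplanned disconnect leaves the definitions in place.
    if event == "reconnecting":
        # Assumption: a request sent during the reconnect lists this tool.
        return tools | {"WaitForMcpServers"}
    raise ValueError(f"unknown event: {event}")


tools = frozenset({"Bash", "mcp__db__query"})
for event in ["dropped", "reconnecting", "reconnecting"]:
    updated = apply_event(tools, event)
    print(event, "kept" if updated == tools else "invalidated")
    tools = updated
# dropped kept
# reconnecting invalidated
# reconnecting kept
```

The second reconnect keeps the cache because `WaitForMcpServers` is already listed.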

When you resume a conversation whose tools load into the prefix, one of its MCP servers can still be connecting as the first request goes out. If the transcript recorded that server's tool definitions, that request includes them as recorded, so it doesn't change when the server finishes connecting with the same tools.

### Enabling or disabling a plugin

When you enable or disable a [plugin](/docs/en/plugins/overview), what the change costs depends on which component types the plugin provides. The cases below cover each component type, when Claude Code applies the change, and what happens when you disable a plugin again in the same session.

#### Plugin components that keep the cache

Claude Code never invalidates the cache for a plugin's skills, commands, agents, hooks, monitors, or themes. It appends their content after the existing conversation, so the next request pays for that content and still reads everything before it from the cache.

#### Plugins that provide MCP servers

When you enable or disable a plugin that provides [MCP servers](/docs/en/plugins/components#mcp-servers), Claude Code follows the same rules as when you [connect or remove an MCP server](#connecting-or-removing-an-mcp-server).

#### Code intelligence plugins

When you enable a [code intelligence plugin](/docs/en/plugins/code-intelligence), Claude gets the [LSP tool](/docs/en/tools-reference#lsp-tool-behavior).

#### When plugin changes apply

A change you make in the `/plugin` menu goes through [`/reload-plugins`](/docs/en/plugins/cli-reference#reload-plugins), which Claude Code runs for you when you close the menu. Any cost comes on the first turn after the change applies. Claude Code can also apply a change on its own:

* For a plugin with a `command` source, Claude Code [can reload the plugin itself](/docs/en/plugins/loading#when-a-command-source-re-runs).
* When you [install a plugin from the `/plugin` interface](/docs/en/plugins/install#install-a-plugin), Claude Code can activate it during the install. The install summary tells you whether it did.
* When you [move the session with `/cd`](/docs/en/permissions#move-the-session-to-another-directory) on v2.1.246 or later, Claude Code applies the plugins the new directory's settings enable, apart from [ones that need an install](/docs/en/plugins/loading#enabled-in-project-settings-but-not-installed). The change is part of the move, without the full re-read warning that pauses a `/reload-plugins`.
* In interactive sessions, when you add or remove a plugin in a [folder of plugins](/docs/en/plugins/create#load-a-directory-or-archive-for-one-session) you passed with `--plugin-dir`, the change applies right away. If applying it would trigger a full re-read, Claude Code holds the change instead and shows a notice to run `/reload-plugins`. Requires Claude Code v2.1.265 or later.

When `/reload-plugins` runs and the reload would trigger a full re-read, Claude Code shows a warning and doesn't apply the reload. Run `/reload-plugins --force` to apply it anyway.

`/reload-plugins` also runs in sessions without an interactive terminal, such as the desktop app, the Agent SDK, and [non-interactive mode](/docs/en/headless) with `-p`, when you type it into the session directly. Requires Claude Code v2.1.260 or later. In those sessions the reload applies everything except [plugin MCP server changes](/docs/en/plugins/cli-reference#reload-plugins).

#### Plugins you enable and then disable in one session

When you disable a plugin you enabled earlier in the session, Claude Code restores the previous request shape. If that prefix is still within its [cache lifetime](#cache-lifetime), the next request reads the older cache entry instead of rebuilding.

### Denying an entire tool

If you add a bare tool name like `Bash` or `WebFetch` as a [deny rule](/docs/en/permissions#manage-permissions), Claude can't call that tool from your next request on, whether you add the rule through `/permissions` or by [editing a settings file directly](/docs/en/settings#when-edits-take-effect). That includes a rule you add through `/permissions` in the middle of a turn.

When [tool search](/docs/en/mcp#scale-with-mcp-tool-search) is active, which is the default on supported models, the request's tool definitions don't change and the cached prefix survives. When tool search is unavailable or disabled, Claude Code removes the definition from the next request, which invalidates the cache. Removing the rule later invalidates it again.

Only a deny rule that matches in the tool-name position blocks a tool this way: a bare tool name, the equivalent `Bash(*)` form, or a [tool-name glob](/docs/en/permissions#tool-name-wildcards) like `"*"`. A glob that matches only MCP tools, such as `"mcp__*"`, blocks those tools the same way. Scoped deny rules like `Bash(rm *)`, and all allow and ask rules, don't change which tools Claude sees. Claude Code checks them when Claude attempts a call, leaving the prefix intact.
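
The distinction between whole-tool and scoped rules can be sketched as a small classifier. It uses Python's `fnmatch` to check a tool-name glob, which must match the full tool name. The function names and the MCP tool name are hypothetical.

```python
from fnmatch import fnmatchcase


def blocks_whole_tool(rule: str, tool: str) -> bool:
    """Hypothetical check: does this deny rule match in the tool-name position?"""
    name, paren, rest = rule.partition("(")
    if paren and rest != "*)":
        return False  # Scoped rules such as Bash(rm *) are checked at call time.
    return fnmatchcase(tool, name)  # The pattern must match the full tool name.


def invalidates_cache(rule: str, tool: str, tool_search: bool) -> bool:
    """The definition is removed from the request only when tool search is off."""
    return blocks_whole_tool(rule, tool) and not tool_search


print(blocks_whole_tool("Bash(*)", "Bash"))                 # True
print(blocks_whole_tool("Bash(rm *)", "Bash"))              # False
print(blocks_whole_tool("mcp__*", "mcp__db__query"))        # True
print(invalidates_cache("Bash", "Bash", tool_search=True))  # False
```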

### Compacting the conversation

[Compaction](/docs/en/context-window#what-survives-compaction) replaces your message history with a summary. This invalidates the conversation layer: the next request has a new, shorter history that doesn't share a prefix with the old one.

* **System prompt**: when the conversation's prompt is current, the next request reads this layer from the cache. If that prompt is out of date, such as after you [resume the conversation](#resuming-a-session), Claude Code switches to the current prompt and the next request rebuilds this layer's cache once.
* **Project context**: Claude Code reloads this layer from disk. It's cached together with the conversation, so after `/compact` or automatic compaction its cache is rebuilt even if its files are unchanged.

To produce the summary, Claude Code sends a separate request that repeats your conversation's system prompt, tools, and the history being summarized, then ends with a summarization instruction. While the cache is warm, that request reads your prefix from the cache, so a mid-session `/compact` costs a fraction of what the context size suggests and spends most of its time generating the summary.

After a break longer than the [cache lifetime](#cache-lifetime), there is no cache left to read, so the summarization request reprocesses that history as uncached input. This is why `/compact` costs the most when you [resume an old session](/docs/en/sessions#resume-a-session). In both the warm and cold cases, the turn after compaction rebuilds the conversation cache for only the much shorter history, so that turn isn't the slow part.
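
A back-of-the-envelope estimate shows the size of the warm and cold gap. On Claude Opus 5.6 and Claude Sonnet 5.6, cache reads bill at 0.05 times the base input rate. The multiple ranges from 0.025 to 0.1 depending on the model, so check the pricing page for your model's figure. The token counts and function name are hypothetical, and output tokens are left out.

```python
CACHE_READ_RATE = 0.05  # Multiple of the base input rate on Opus 5.6 and Sonnet 5.6.


def summarization_input_cost(prefix_tokens: int, instruction_tokens: int, warm: bool) -> int:
    """Hypothetical estimate, in base-rate input token equivalents."""
    rate = CACHE_READ_RATE if warm else 1.0
    # The trailing instruction is new content, so it is uncached in both cases.
    return round(prefix_tokens * rate + instruction_tokens)


print(summarization_input_cost(150_000, 500, warm=True))   # 8000
print(summarization_input_cost(150_000, 500, warm=False))  # 150500
```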

> [!TIP]
>
> Compaction works in your favor when the context you discard is content you no longer need. To choose when its overhead happens, run `/compact` at a natural break in your work, such as between tasks, instead of waiting for auto-compaction to trigger mid-task. If you've gone down a path you want to abandon entirely, [`/rewind`](#rewinding-the-conversation) to an earlier turn instead. Rewinding truncates back to a prefix that is already cached, rather than building a new one as compaction does.

If you leave a long conversation idle while it is on the [one-hour TTL](#which-ttl-each-request-gets), Claude Code can compact it. To turn idle compaction off, set [`idleCompaction`](/docs/en/settings-reference#idlecompaction) to `false`, which requires Claude Code v2.1.290 or later.

### Accumulating many images

The API limits how many images and PDFs each request can carry. For the current numbers, see [Request limits](https://platform.claude.com/docs/en/build-with-claude/vision#request-limits) in the API docs. Claude Code also caps the total size of the images and PDFs in a request, so large screenshots reach the limit with fewer images than small ones.

When the next request would exceed either limit, Claude Code removes a batch of older images and PDFs from what it sends. Claude can no longer see the removed items, so share one again if Claude needs it.

Removing images changes the messages that held them, so the next request reprocesses the conversation from the earliest of those messages onward. Because Claude Code removes a batch at a time, you see one slower turn per batch rather than one with each new screenshot.
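
Counting the slow turns shows what batching saves. This sketch assumes one new image per turn and a count-based limit only. The limit, the batch size, and the function name are hypothetical, not Claude Code's actual values.

```python
def count_slow_turns(images: int, limit: int, batch: int) -> int:
    """Hypothetical model: count turns on which older images are removed."""
    kept = 0
    slow_turns = 0
    for _ in range(images):
        kept += 1  # Assumption: one new image per turn.
        if kept > limit:
            kept -= batch  # Removal edits earlier messages, so the prefix changes.
            slow_turns += 1
    return slow_turns


print(count_slow_turns(images=40, limit=20, batch=1))   # 20
print(count_slow_turns(images=40, limit=20, batch=10))  # 2
```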

### Upgrading Claude Code

A new Claude Code version typically updates the system prompt or tool definitions, so the first conversation you start after an upgrade builds its cache from the top. [Auto-update](/docs/en/setup#auto-updates) downloads new versions in the background but applies them on the next launch, never mid-session, so you see this as an uncached first turn after restarting rather than a surprise during a session. Set `DISABLE_AUTOUPDATER=1` to control when upgrades apply.

> [!NOTE]
>
> For what it costs to resume a conversation you started before the upgrade, see [Resuming a session](#resuming-a-session).

## Actions that keep the cache

These actions either append to the end of the conversation or don't touch the request at all.

* [Editing files in your repository](#editing-files-in-your-repository)
* [Editing CLAUDE.md mid-session](#editing-claude-md-mid-session)
* [Switching between Manual and accept edits](#changing-permission-mode)
* [Changing output style](#changing-output-style)
* [Invoking skills and commands](#invoking-skills-and-commands)
* [Running `/recap`](#running-%2Frecap)
* [Rewinding the conversation](#rewinding-the-conversation)
* [Spawning a subagent](#subagents-and-the-cache)

### Editing files in your repository

When you edit a source file Claude already read, the cached prefix stays intact, because your edit doesn't change the copy already in the conversation.

### Editing CLAUDE.md mid-session

When you edit your project-root or user-level CLAUDE.md mid-session, the cached prefix stays intact. Claude Code reads these files at session start and holds them in memory. To reload them, run `/clear` or `/compact`, or restart Claude Code.

[Nested CLAUDE.md files in subdirectories](/docs/en/memory#how-claude-md-files-load) and [rules with `paths:` frontmatter](/docs/en/memory#path-specific-rules) load later, on demand. If you edit one before it loads, the edit takes effect. After it loads, the content is part of the conversation history, so a mid-session edit doesn't retroactively change it.

### Changing permission mode

Switching between the Manual and accept edits [permission modes](/docs/en/permission-modes) keeps the cache. With the [`opusplan`](/docs/en/model-config#opusplan-model-setting) model setting, entering or leaving plan mode can be a [model switch](#switching-models).

### Changing output style

When you switch [output styles](/docs/en/output-styles) mid-session with [`/output-style`](/docs/en/output-styles#change-your-output-style), `/config`, or the `outputStyle` setting, Claude uses the new style starting with your next message. Claude Code delivers the new style's instructions as a message in the conversation, so that request still reads the system prompt and the earlier conversation from the cache.

### Invoking skills and commands

[Skills](/docs/en/skills) and [commands](/docs/en/commands) inject their instructions as user messages at the point of invocation. Nothing earlier in the conversation changes. A skill or command whose [`model` value applies](/docs/en/skills#frontmatter-reference) can be a [model switch](#switching-models) for that turn.

### Running `/recap`

[`/recap`](/docs/en/interactive-mode#session-recap) generates a summary for display in your terminal. Unlike `/compact`, it appends the summary as command output rather than replacing your message history, so the cached prefix stays intact.

### Rewinding the conversation

[`/rewind`](/docs/en/checkpointing) truncates your conversation back to an earlier turn. The remaining history is the same content the cache was built from at that point, and the system prompt and project context layers are unchanged, so the next request hits the earlier cache entry. Every turn since then has read through that prefix, which keeps the entry warm even if the original turn is older than the TTL.

Restoring file checkpoints alongside the conversation has no separate effect on the cache.
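
A toy cache can show why a rewind still hits while a compacted history doesn't. It assumes one entry per turn boundary and that each request refreshes every prefix it contains. The class, turn labels, and timings are hypothetical.

```python
class PrefixCache:
    """Hypothetical cache with one entry per turn-boundary prefix."""

    def __init__(self, ttl_minutes: int) -> None:
        self.ttl = ttl_minutes
        self.expires: dict[tuple[str, ...], int] = {}

    def send(self, history: list[str], now: int) -> int:
        """Return how many leading turns were read from cache."""
        hit = 0
        for n in range(1, len(history) + 1):
            prefix = tuple(history[:n])
            if self.expires.get(prefix, now) > now:
                hit = n
            # Assumption: reading through a prefix refreshes its entry.
            self.expires[prefix] = now + self.ttl
        return hit


cache = PrefixCache(ttl_minutes=5)
cache.send(["turn 1"], now=0)
cache.send(["turn 1", "turn 2"], now=4)
cache.send(["turn 1", "turn 2", "turn 3"], now=8)
print(cache.send(["turn 1", "new path"], now=12))  # 1: rewind reuses turn 1
print(cache.send(["summary", "next"], now=12))     # 0: compaction starts a new prefix
```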

## Resuming a session

When you [resume a session](/docs/en/sessions#resume-a-session), the next request reads from the cache whatever part of its prefix is unchanged and still within the [cache lifetime](#cache-lifetime). The layer table at the top of this page says what changes each layer.

A [Claude Code upgrade](#upgrading-claude-code), or different [`--append-system-prompt`](/docs/en/cli-reference#system-prompt-flags) text on the resume, produces a different system prompt. By default, the resumed conversation keeps the system prompt it started with, so its history still sits behind the same prompt. The change takes effect once the conversation is compacted or when you start a new conversation. [System prompt flags in resumed conversations](/docs/en/cli-reference#system-prompt-flags-in-resumed-conversations) covers the cases where Claude Code rebuilds the prompt on every request instead.

## Cache lifetime

Cached prefixes expire after a period of inactivity. Each request that hits the cache resets the timer, so the cache stays warm as long as you keep working. After a long enough gap, the next request recomputes the full input and re-establishes the cache, which is why the first turn back after stepping away can be noticeably slower.
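
The timer behaves like a sliding window: the gap between requests matters, not the age of the entry. A minimal sketch, assuming every request shares the same prefix. The function name and request times are hypothetical.

```python
def cache_hits(request_minutes: list[int], ttl_minutes: int) -> list[bool]:
    """Hypothetical model: report whether each request finds a live entry."""
    hits = []
    expires_at = None
    for now in request_minutes:
        hits.append(expires_at is not None and now < expires_at)
        # A hit resets the timer; a miss writes a new entry with a fresh timer.
        expires_at = now + ttl_minutes
    return hits


print(cache_hits([0, 4, 8, 12, 20], ttl_minutes=5))  # [False, True, True, True, False]
```

The request at minute 12 hits even though the entry was first written 12 minutes earlier. The eight-minute gap before the last request causes the miss.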

The time to live (TTL) controls how long a gap the cache survives. The API offers two: a five-minute TTL, and a [one-hour TTL](https://platform.claude.com/docs/en/build-with-claude/prompt-caching#1-hour-cache-duration) that keeps the cache warm through longer breaks but [charges a higher rate for cache writes](https://platform.claude.com/docs/en/build-with-claude/prompt-caching#pricing). The longer TTL helps when you leave a session idle and come back to it, because you skip the reprocessing an expired prefix costs. It costs more on short bursts of work that never idle past five minutes, where the higher write rate applies and the longer cache lifetime goes unused.
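
To compare the two TTLs for your own work pattern, you can estimate input cost from the gaps between requests. This sketch uses write rates of 1.25 and 2 times the base input rate and a read rate of 0.05 times, the rate on Claude Opus 5.6 and Claude Sonnet 5.6. The read rate ranges from 0.025 to 0.1 times depending on the model, so check your model's figure on the pricing page. It also holds the context size fixed, and the function name and gaps are hypothetical.

```python
# Multiples of the base input rate. The read rate is for Opus 5.6 and Sonnet 5.6.
WRITE_RATE = {"5m": 1.25, "1h": 2.0}
READ_RATE = 0.05
TTL_MINUTES = {"5m": 5, "1h": 60}


def input_cost(ttl: str, context_tokens: int, gaps_minutes: list[int]) -> int:
    """Hypothetical estimate, in base-rate input token equivalents."""
    total = context_tokens * WRITE_RATE[ttl]  # The first request writes the cache.
    for gap in gaps_minutes:
        warm = gap < TTL_MINUTES[ttl]
        total += context_tokens * (READ_RATE if warm else WRITE_RATE[ttl])
    return round(total)


burst, idle = [1, 2, 1], [20, 30, 15]
print(input_cost("5m", 100_000, burst), input_cost("1h", 100_000, burst))  # 140000 215000
print(input_cost("5m", 100_000, idle), input_cost("1h", 100_000, idle))    # 500000 215000
```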

### Which TTL each request gets

Claude Code decides the TTL per request, and every request falls in one of two fixed buckets:

* **Main conversation**: your interactive turns, non-interactive `-p` runs, and Agent SDK turns, plus the helpers Claude Code runs inline with them
* **Everything else**: the requests Claude Code makes outside that conversation, such as [subagents](/docs/en/sub-agents), [workflows](/docs/en/workflows), in-process [teammates](/docs/en/agent-teams), forks, compaction, and session titles

Unless you choose a TTL yourself, Claude Code requests the one-hour TTL only on a Claude subscription within your plan's included usage. In that case, the one-hour TTL applies to the main conversation and to a small set of helper requests that Anthropic controls server-side. This table gives each bucket's default TTL under both kinds of billing.

| Request bucket | Claude subscription, within plan usage | Usage credits past your plan's limit, API key, or cloud provider |
| - | - | - |
| Main conversation | One hour | Five minutes |
| Everything else | Five minutes, except the server-controlled helper requests, which get one hour | Five minutes |

Once you go over your plan's usage limit and Claude Code draws on [usage credits](https://support.claude.com/en/articles/12429409-extra-usage-for-paid-claude-plans), you are billed for that usage. Claude Code then drops the main conversation to the five-minute TTL, which charges a lower rate for cache writes. To keep the one-hour TTL there, [choose the TTL yourself](#choose-the-ttl-yourself).
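
The defaults in the table reduce to two checks, sketched here. The function, its parameters, and the bucket labels are hypothetical.

```python
def default_ttl(bucket: str, within_plan_usage: bool, server_helper: bool = False) -> str:
    """Hypothetical summary of the default TTL; bucket is "main" or "other"."""
    if not within_plan_usage:
        return "5m"  # Usage credits, API key, or cloud provider.
    return "1h" if bucket == "main" or server_helper else "5m"


print(default_ttl("main", within_plan_usage=True))   # 1h
print(default_ttl("other", within_plan_usage=True))  # 5m
print(default_ttl("main", within_plan_usage=False))  # 5m
```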

### Choose the TTL yourself

You can set a TTL for either bucket. Each control takes `5m` or `1h`, and Claude Code ignores any other value.

* **Main conversation**: the [`promptCacheTtl`](/docs/en/settings-reference#promptcachettl) setting, or the `CLAUDE_CODE_PROMPT_CACHE_TTL` [environment variable](/docs/en/env-vars)
* **Everything else**: the [`subagentPromptCacheTtl`](/docs/en/settings-reference#subagentpromptcachettl) setting, or the `CLAUDE_CODE_SUBAGENT_PROMPT_CACHE_TTL` environment variable

Both settings and both environment variables require Claude Code v2.1.242 or later. If you sign in with an API key or use a cloud provider, set `promptCacheTtl` to `1h` to give the main conversation a one-hour cache. Requests outside it keep the five-minute default until you choose a TTL for that bucket too.

When more than one control applies, Claude Code takes the first match in this order:

1. `FORCE_PROMPT_CACHING_5M=1`, which forces five minutes for both buckets
2. The bucket's environment variable
3. The bucket's setting
4. For a subagent's requests, the `cacheTtl` value in the subagent's [`experimental` frontmatter field](/docs/en/sub-agents#supported-frontmatter-fields), which requires Claude Code v2.1.248 or later. Claude Code ignores a `1h` there while your Claude subscription is using usage credits
5. `ENABLE_PROMPT_CACHING_1H=1`, which requests one hour for both buckets
6. The [default for the request's bucket](#which-ttl-each-request-gets)
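
The order above can be sketched as a chain of early returns. The variable and setting names come from this page, while the function, its parameters, and the bucket labels are hypothetical. It assumes an ignored value falls through to the next control.

```python
from typing import Optional

VALID = {"5m", "1h"}
CONTROLS = {  # Hypothetical bucket labels mapped to (environment variable, setting).
    "main": ("CLAUDE_CODE_PROMPT_CACHE_TTL", "promptCacheTtl"),
    "other": ("CLAUDE_CODE_SUBAGENT_PROMPT_CACHE_TTL", "subagentPromptCacheTtl"),
}


def resolve_ttl(
    bucket: str,
    env: dict,
    settings: dict,
    default: str,
    subagent_ttl: Optional[str] = None,
    using_credits: bool = False,
) -> str:
    """Return the first matching TTL; ignored values are assumed to fall through."""
    env_name, setting_name = CONTROLS[bucket]
    if env.get("FORCE_PROMPT_CACHING_5M") == "1":
        return "5m"
    if env.get(env_name) in VALID:
        return env[env_name]
    if settings.get(setting_name) in VALID:
        return settings[setting_name]
    # A subagent's 1h value is ignored while the subscription uses usage credits.
    if subagent_ttl == "5m" or (subagent_ttl == "1h" and not using_credits):
        return subagent_ttl
    if env.get("ENABLE_PROMPT_CACHING_1H") == "1":
        return "1h"
    return default


settings = {"promptCacheTtl": "1h"}
print(resolve_ttl("main", {}, settings, "5m"))   # 1h
print(resolve_ttl("other", {}, settings, "5m"))  # 5m
print(resolve_ttl("main", {"FORCE_PROMPT_CACHING_5M": "1"}, settings, "5m"))  # 5m
```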

Set `FORCE_PROMPT_CACHING_5M=1` when you're debugging cache behavior, comparing the two TTLs, or overriding a longer TTL set in [managed settings](/docs/en/managed-settings).

To confirm which TTL your main conversation's cache writes used, run `claude -p "hello" --output-format json` and read `usage.cache_creation` in the result. Claude Code reports one-hour cache writes under `ephemeral_1h_input_tokens` and five-minute cache writes under `ephemeral_5m_input_tokens`.
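
A short script can run that check for you. It assumes `claude` is on your `PATH` and that the output is a single JSON object with a top-level `usage` key. The function names and sample counts are hypothetical.

```python
import json
import subprocess

FIELDS = {"1h": "ephemeral_1h_input_tokens", "5m": "ephemeral_5m_input_tokens"}


def fetch_result() -> dict:
    """Hypothetical helper: run the command and parse its JSON output."""
    completed = subprocess.run(
        ["claude", "-p", "hello", "--output-format", "json"],
        capture_output=True,
        text=True,
        check=True,
    )
    return json.loads(completed.stdout)


def ttls_written(result: dict) -> list[str]:
    """List the TTLs with a nonzero cache write count."""
    # Assumption: usage sits at the top level of the result.
    creation = result.get("usage", {}).get("cache_creation", {})
    return [ttl for ttl, field in FIELDS.items() if creation.get(field, 0) > 0]


# Made-up counts that stand in for real output.
sample = {
    "usage": {
        "cache_creation": {
            "ephemeral_1h_input_tokens": 1200,
            "ephemeral_5m_input_tokens": 0,
        }
    }
}
print(ttls_written(sample))  # ['1h']
```

Call `ttls_written(fetch_result())` to check a live request. An empty list means the result reported no cache writes under either field.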

To get one hour through a gateway or on Amazon Bedrock:

* **LLM gateway you set with `ANTHROPIC_BASE_URL`**: part of the one-hour request travels in the `anthropic-beta` header, so configure the gateway to [forward that header unchanged](/docs/en/llm-gateway-protocol#request-headers)
* **[Claude apps gateway](/docs/en/claude-apps-gateway)**: ask your administrator to request the one-hour TTL in a [gateway policy](/docs/en/claude-apps-gateway-config#one-hour-prompt-cache)
* **Amazon Bedrock**: prompt caching support, minimum cacheable prefix length, and one-hour TTL availability all vary by model. If cache token counts stay at zero, check [supported models, regions, and limits](https://docs.aws.amazon.com/bedrock/latest/userguide/prompt-caching.html#prompt-caching-models) in the Amazon Bedrock documentation.

## Cache scope

In Claude Code, the cache is effectively scoped to one machine and directory. The system prompt embeds your auto memory paths, and the conversation opens with an announcement of the working directory, platform, shell, and OS version. Two sessions in different directories therefore build different prefixes and miss each other's cache. Within one directory, sharing depends on when the sessions run:

* Sessions you run in parallel in the same directory build matching prefixes and can read each other's cache.
* Sequential sessions share the prefix only when the git status snapshot taken at startup matches, since each conversation also carries the branch and recent commits from that snapshot.

The underlying API cache is broader. Caches are isolated between organizations, and on some providers, [between workspaces within an organization](https://platform.claude.com/docs/en/build-with-claude/prompt-caching#cache-storage-and-sharing). Within those boundaries, two requests share a cache only when their model, [speed](#turning-on-fast-mode), and prefix match.
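
One way to picture these rules is as a lookup key built from everything that has to match. This is a simplified sketch, not how the API stores caches: the `CacheKey` fields and sample values are hypothetical, and it compares the session's opening context as a whole instead of matching a token prefix.

```python
from dataclasses import dataclass, replace


@dataclass(frozen=True)
class CacheKey:
    """Hypothetical model: two sessions share a cache only if every field is equal."""
    # API-level boundaries. Workspace isolation applies on some providers only.
    organization: str
    workspace: str
    model: str
    speed: str
    # Values Claude Code places in the prefix.
    memory_path: str
    working_directory: str
    git_snapshot: tuple  # branch and recent commits taken at startup


# All values below are placeholders.
first = CacheKey("org-a", "ws-1", "model-x", "standard",
                 "/memory/app", "/work/app", ("main", "commit-1"))

parallel = replace(first)  # same directory, same snapshot
other_directory = replace(first, memory_path="/memory/api", working_directory="/work/api")
after_commit = replace(first, git_snapshot=("main", "commit-2"))

print(first == parallel)         # prints True
print(first == other_directory)  # prints False
print(first == after_commit)     # prints False
```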

For Agent SDK callers running fleets of automated processes, see [improve prompt caching across users and machines](/docs/en/agent-sdk/modifying-system-prompts#improve-prompt-caching-across-users-and-machines) to move the auto memory location out of the system prompt.

## Check cache performance

Cache performance shows up as two token counts that the API reports on every response. The most direct way to watch them live is a [status line script](/docs/en/statusline) that reads the `current_usage` object:

| Field | Meaning |
| - | - |
| `cache_creation_input_tokens` | Tokens written to the cache on this turn, billed at the cache write rate |
| `cache_read_input_tokens` | Tokens served from cache on this turn, billed at the model's [cached token rate](https://platform.claude.com/docs/en/about-claude/pricing), below the standard input rate |

A high read-to-creation ratio means caching is working well. If creation stays high turn after turn, something is changing in your prefix. The [actions that invalidate the cache](#actions-that-invalidate-the-cache) section lists the usual causes.
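
A minimal sketch of turning the two counts into a status line. It assumes `current_usage` is nested under `context_window` in the status line input and can be empty before the first response, so check the [status line reference](/docs/en/statusline) for the exact shape. The `cache_status` helper is hypothetical and the sample counts are placeholders.

```python
def cache_status(payload: dict) -> str:
    """Hypothetical helper: summarize this turn's cache reads and writes."""
    # Assumption: current_usage lives under context_window and may be missing or null.
    usage = (payload.get("context_window") or {}).get("current_usage")
    if not usage:
        return "cache: no data yet"

    read = usage.get("cache_read_input_tokens", 0)
    created = usage.get("cache_creation_input_tokens", 0)
    total = read + created
    if total == 0:
        return "cache: no reads or writes"

    # Report reads as a share of reads plus writes, which stays defined when writes are zero.
    return f"cache: {read} read, {created} written ({read / total:.0%} read)"


# Placeholder counts for illustration.
sample = {"context_window": {"current_usage": {
    "cache_read_input_tokens": 9000,
    "cache_creation_input_tokens": 1000,
}}}
print(cache_status(sample))  # prints cache: 9000 read, 1000 written (90% read)
```

In a real status line script, import `json` and `sys`, then replace the sample with `print(cache_status(json.load(sys.stdin)))`.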

For a per-session summary, run `/usage`. After the main conversation's first response, Claude Code adds a [`Prompt cache (main)` line](/docs/en/costs#prompt-cache-statistics) to the Session block, showing the session's hit ratio, miss count, and whether the cache is warm right now. A status line script can read the same numbers from the [`prompt_cache` object](/docs/en/statusline#prompt-cache-fields). The `Prompt cache (main)` line and the `prompt_cache` object both require Claude Code v2.1.251 or later.

The `Prompt cache (main)` line also names the likely cause of the last miss when Claude Code can identify one, for example `likely cause: tool definitions changed`. The likely-cause text requires Claude Code v2.1.260 or later.

For visibility across an organization, the OpenTelemetry exporter reports cache read and creation tokens per user and session. See [Monitor usage](/docs/en/monitoring-usage) for the metric and event attribute reference.

### Check the prompt cache in VS Code

In the [VS Code extension](/docs/en/vs-code), the **prompt cache clock**, a clock icon in the chat panel's prompt box, estimates how much time the conversation's [prompt cache](#how-the-cache-is-organized) has left before it expires. It counts down from the cache's five-minute or one-hour [lifetime](#cache-lifetime), and each response that uses the cache restarts the countdown. Apart from compaction, the [actions that invalidate the cache](#actions-that-invalidate-the-cache) don't reset the clock.

Where you see the minutes left in the countdown depends on the **New Look** setting:

* With the [**New Look** setting](/docs/en/vs-code-settings#turn-the-new-look-on-or-off) off, the icon shows the minutes left during the countdown, such as **12m**.
* With the **New Look** setting on, the icon stays hidden during the countdown, so hover over the model name in the prompt box to see the minutes left. After you change the model, effort level, thinking, or fast mode, the countdown continues, but you don't see the minutes until the next response.

When the countdown runs out, or right after the conversation is [compacted](#compacting-the-conversation), the icon appears without minutes until the next response. Once the countdown has run out, the cache has likely expired, so the response to your next message can be slower and more expensive while the cache rebuilds. If the five-minute lifetime keeps running out between your messages, see [Choose the TTL yourself](#choose-the-ttl-yourself).
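
The clock's behavior can be sketched as a small state machine. This is a rough model, not the extension's code: the `CacheClock` class is hypothetical, and the **New Look** display differences are left out.

```python
from typing import Optional


class CacheClock:
    """Hypothetical model of the countdown. Times are in seconds."""

    def __init__(self, ttl_seconds: int) -> None:
        self.ttl_seconds = ttl_seconds
        self.started_at: Optional[float] = None

    def on_cached_response(self, now: float) -> None:
        # Each response that uses the cache restarts the countdown.
        self.started_at = now

    def on_compaction(self) -> None:
        # Compaction clears the minutes until the next response.
        self.started_at = None

    def minutes_left(self, now: float) -> Optional[float]:
        # None stands for the icon shown without minutes.
        if self.started_at is None:
            return None
        remaining = self.ttl_seconds - (now - self.started_at)
        if remaining <= 0:
            return None
        return remaining / 60


clock = CacheClock(ttl_seconds=3600)  # one-hour lifetime
clock.on_cached_response(now=0)
print(clock.minutes_left(now=48 * 60))  # prints 12.0
print(clock.minutes_left(now=61 * 60))  # prints None
```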

## Subagents and the cache

A [subagent](/docs/en/sub-agents) starts its own conversation with its own system prompt and tool set, separate from the parent's. Its first request doesn't read the parent's cache, because the two prefixes differ, and it warms a cache of its own across its turns. Subagents fall outside the main-conversation [TTL bucket](#which-ttl-each-request-gets), so they get five minutes even on a subscription until you [choose a longer one](#choose-the-ttl-yourself).

The parent's cache is unaffected. From the parent's side, the subagent's call and result append to the conversation, leaving the parent's prefix intact.

A [fork](/docs/en/sub-agents#fork-the-current-conversation), by contrast, inherits the parent's system prompt, tools, and conversation history exactly, so its first request reads the parent's cache.
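
The difference comes down to how much of each request's start matches what the parent cached. A minimal sketch, assuming each request is a list of coarse text segments instead of tokens. The `shared_prefix_length` helper, the segment order, and the segment contents are hypothetical.

```python
def shared_prefix_length(cached: list, request: list) -> int:
    """Hypothetical helper: count leading segments that match exactly."""
    count = 0
    for old, new in zip(cached, request):
        if old != new:
            break  # the first mismatch ends the reusable prefix
        count += 1
    return count


# Assumption: coarse placeholder segments stand in for the real token sequence.
parent = ["system: main", "tools: main", "user: fix the test", "assistant: looking"]

# A subagent starts from its own system prompt and tool set.
subagent = ["system: reviewer", "tools: read-only", "user: review the diff"]
# A fork inherits the parent's request exactly, then adds its task.
fork = parent + ["user: try another approach"]
# The parent only appends the subagent's call and result.
parent_next = parent + ["call: subagent", "result: review done"]

print(shared_prefix_length(parent, subagent))     # prints 0
print(shared_prefix_length(parent, fork))         # prints 4
print(shared_prefix_length(parent, parent_next))  # prints 4
```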

Other requests can also read a prefix that an earlier request cached:

* **Session copies**: a session you [copy with `/fork`](/docs/en/agent-view#copy-the-session-with-%2Ffork) receives its isolation instruction as a message at the end of the copied conversation, so the cache that the original conversation built stays intact.
* **Compaction**: the summarization call described in [Compacting the conversation](#compacting-the-conversation) uses the same prefix-sharing approach as a fork.
* **Resumed subagents**: when Claude [resumes a subagent](/docs/en/sub-agents#resume-subagents), the resumed run's first request can read the cache the original run warmed.
* **Workflow fan-outs**: in a [workflow fan-out](/docs/en/workflows#prompt-caching-in-a-fan-out) of same-prefix agents, Claude Code holds every agent except the first for up to 5 seconds by default, so the held agents' first requests can read the prefix that the first agent cached.

## Disable prompt caching

Turning caching off is occasionally useful when you debug how a specific model or provider handles it. To do so, set one of these environment variables to `1`:

| Variable | Effect |
| - | - |
| `DISABLE_PROMPT_CACHING` | Disable for all models |
| `DISABLE_PROMPT_CACHING_HAIKU` | Disable for the default Haiku model |
| `DISABLE_PROMPT_CACHING_SONNET` | Disable for the default Sonnet model |
| `DISABLE_PROMPT_CACHING_OPUS` | Disable for the default Opus model |
| `DISABLE_PROMPT_CACHING_FABLE` | Disable for Fable only |

The `DISABLE_PROMPT_CACHING_HAIKU` variable applies to the default Haiku model, which is the model the `haiku` alias resolves to. It disables caching wherever that model runs, including the main conversation when you use it as your main model. Covering the main conversation requires Claude Code v2.1.283 or later.

The Sonnet and Opus variables cover only your [default version](/docs/en/model-config#model-aliases) of that model. For example, if your default Sonnet is Sonnet 5.6, `DISABLE_PROMPT_CACHING_SONNET` leaves caching on for Sonnet 5. To turn caching off for another version, set `DISABLE_PROMPT_CACHING`.
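
A minimal sketch of this matching rule for the Haiku, Sonnet, and Opus variables. The `caching_disabled` helper and the `defaults` mapping are hypothetical, display names stand in for model IDs, and the Fable variable is left out.

```python
from typing import Mapping


def caching_disabled(model: str, env: Mapping[str, str], defaults: Mapping[str, str]) -> bool:
    """Hypothetical model: defaults maps an alias to the version it resolves to."""
    # The global variable covers every model and version.
    if env.get("DISABLE_PROMPT_CACHING") == "1":
        return True
    # Each per-model variable covers only the default version for its alias.
    for alias in ("haiku", "sonnet", "opus"):
        variable = f"DISABLE_PROMPT_CACHING_{alias.upper()}"
        if env.get(variable) == "1" and model == defaults.get(alias):
            return True
    return False


# Assumption: display names stand in for model IDs.
defaults = {"sonnet": "Sonnet 5.6"}
env = {"DISABLE_PROMPT_CACHING_SONNET": "1"}

print(caching_disabled("Sonnet 5.6", env, defaults))  # prints True
print(caching_disabled("Sonnet 5", env, defaults))    # prints False
```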

### Set caching policy for an organization

To turn caching off for your organization, set `DISABLE_PROMPT_CACHING` in [managed settings](/docs/en/managed-settings):

```json managed-settings.json theme={null}
{
  "env": {
    "DISABLE_PROMPT_CACHING": "1"
  }
}
```

To set [how long the main conversation's cache lasts](#choose-the-ttl-yourself) instead, set `CLAUDE_CODE_PROMPT_CACHE_TTL` in the `env` block of managed settings.
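
If you generate managed settings from a script, the sketch below adds the variable while keeping the other `env` entries. The `with_env` helper and `EXAMPLE_VARIABLE` are hypothetical, and it assumes the variable accepts the same `1h` value as the `promptCacheTtl` setting.

```python
import json


def with_env(settings: dict, name: str, value: str) -> dict:
    """Hypothetical helper: return a copy of settings with one env entry added."""
    # Merge into the existing env block so other variables are preserved.
    return {**settings, "env": {**settings.get("env", {}), name: value}}


# EXAMPLE_VARIABLE is a placeholder for entries you already manage.
current = {"env": {"EXAMPLE_VARIABLE": "keep-me"}}

# Assumption: "1h" is an accepted value for this variable.
updated = with_env(current, "CLAUDE_CODE_PROMPT_CACHE_TTL", "1h")
print(json.dumps(updated, indent=2))  # contents for managed-settings.json
```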

## Related resources

* [Lessons from building Claude Code: Prompt caching is everything](https://claude.com/blog/lessons-from-building-claude-code-prompt-caching-is-everything): the design rationale for plan mode, deferred tool loading, and compaction
* [Explore the context window](/docs/en/context-window): what loads into context and when
* [Reduce token usage](/docs/en/costs#reduce-token-usage): strategies beyond caching for managing context size
* [Track and reduce costs](/docs/en/agent-sdk/cost-tracking): cache token tracking and TTL configuration for Agent SDK callers
* [Prompt caching](https://platform.claude.com/docs/en/build-with-claude/prompt-caching): the underlying API mechanism, breakpoints, and pricing