# Prompt library
Source: https://code.claude.com/docs/en/prompt-library

Copy-paste prompts for Claude Code, tagged by task and role.

Copy any prompt in this library into Claude Code to try a way of working you haven't used yet, or to get moving when you're not sure where to start.

The prompts are collected from various Anthropic guides, including [Common workflows](/docs/en/common-workflows), [Best practices](/docs/en/best-practices), and [How Anthropic teams use Claude Code](https://claude.com/blog/how-anthropic-teams-use-claude-code). They're starting points rather than scripts. Select a prompt's title and read **Why this works** to see the pattern behind it so you can write your own.

Before you send an example prompt to Claude Code, replace details such as file names and numbers with your own.

* **Get oriented in a new repository**: `give me an overview of this codebase: architecture, key directories, and how the pieces connect`
* **Explain unfamiliar code**: `explain what src/scheduler/queue.ts does and how data flows through it. write it up as an HTML page with a diagram, then open it in my browser`
* **Find where something happens**: `where do we validate uploaded file types?`
* **Check what breaks before you delete**: `what would break if I deleted the retryWithBackoff helper?`
* **Trace how code evolved**: `look through the commit history of internal/auth/session.go and summarize how it evolved and why`
* **Scope a change before you start**: `which files would I need to touch to add a dark mode toggle to settings?`
* **Ask the codebase a product question**: `I am a PM. walk me through what happens when a user clicks Export to PDF, from the UI down to the result`
* **Plan a multi-file change before touching code**: `plan how to refactor the payment module to support multiple currencies. list the files you would change, but don't edit anything yet`
* **Draft a spec by interview**: `I want to build per-workspace rate limits. interview me about implementation, UX, edge cases, and tradeoffs until we have covered everything, then write the spec to SPEC.md`
* **Turn a meeting into tickets**
  * Needs: your issue tracker added as a [claude.ai connector](/docs/en/mcp#use-mcp-servers-from-claude-ai) or [MCP server](/docs/en/mcp).
  * `read @meeting-notes.md and write up the action items, then create a ticket in our issue tracker for each one, with acceptance criteria`
* **Map edge cases before building**: `list the error states, empty states, and edge cases for the file upload flow that the design needs to cover`
* **Turn a mockup into a working prototype**
  * Paste, drag, or @-mention your mockup image, then send this:
  * `here is a mockup. build a working prototype I can click through, matching the layout and states shown`
* **Implement from a screenshot and self-check**
  * Needs: a way for Claude to render and screenshot the result. The [Desktop app](/docs/en/desktop#preview-your-app) has this built in. In the terminal, install the [Chrome extension](/docs/en/chrome) or a Playwright [MCP](/docs/en/mcp) server.
  * Paste, drag, or @-mention your design image, then send this:
  * `implement this design, then take a screenshot of the result, compare it to the original, and fix any differences`
* **Follow an existing pattern**: `look at how the existing webhook handler is implemented to understand the pattern, then build a payments webhook handler the same way`
* **Generate docs for undocumented code**: `find the public functions in src/auth/ without JSDoc comments and add them, matching the style already used in the file`
* **Add a small, well-defined feature**: `add a /health endpoint that returns the app version and uptime`
* **Build a small internal tool from scratch**: `create a drag-and-drop Kanban board with three columns using HTML, CSS, and vanilla JavaScript, then open it in my browser`
* **Work an issue end to end**
  * Needs: the [gh CLI](https://cli.github.com) authenticated, or GitHub added as a [claude.ai connector](/docs/en/mcp#use-mcp-servers-from-claude-ai).
  * `read issue #312, implement the fix, and run the tests`
* **Find and update copy across the codebase**: `find every place we say "Sign up free" or a close variant, show me each one in context, then update them all to "Start free trial". leave tests and the changelog alone`
* **Draft a document from past examples**: `read the privacy impact assessments in legal/pia/ to learn the structure and voice, then draft a new one for the new analytics integration`
* **Write tests, run them, fix failures**: `write tests for app/parsers/feed.py, run them, and fix any failures`
* **Drive implementation from tests**: `write tests for the password reset flow first, then implement it until they pass`
* **Fill gaps from a coverage report**: `read coverage/coverage-summary.json and add tests for the lowest-covered files until each is above 80%`
* **Migrate a pattern across the codebase**: `migrate everything from the old logging API to the structured logger: identify every place that needs to change, then make the changes`
* **Port code to another language**: `port this Python module to Rust, keeping the same public API and test behavior`
* **Optimize against a measurable target**: `optimize the search query to bring p95 latency from 2s down to under 500ms`
* **Fix a precise visual bug**: `the login button extends 20px beyond the card border on mobile. fix it.`
* **Review your changes before you commit**: `review my uncommitted changes and flag anything that looks risky before I commit`
* **Review a pull request**
  * Needs: the [gh CLI](https://cli.github.com) authenticated, or GitHub added as a [claude.ai connector](/docs/en/mcp#use-mcp-servers-from-claude-ai).
  * `review PR #247 and summarize what changed, then list any concerns`
* **Review infrastructure changes before applying**
  * Paste your plan output into the prompt first, then send this:
  * `here is my Terraform plan output. what is this going to do, and is anything here going to cause problems?`
* **Run a security review with a subagent**: `use a subagent to review src/api/ for security issues and report what it finds`
* **Catch issues before formal review**: `review launch-post.md for unsupported claims, missing attributions, and brand-guideline issues and list anything I should fix before it goes to legal`
* **Course-correct a wrong approach**: `that is not right: the function signature needs to stay backward-compatible. try a different approach`
* **Narrow the scope of a change**: `that is too much. keep only the changes to the validation logic in src/forms/ and undo your other edits`
* **Turn a correction into a rule**: `you keep using default exports when this project uses named exports. add a rule to CLAUDE.md so this stops happening`
* **Resolve merge conflicts**: `resolve the merge conflicts in this branch and explain what you kept from each side`
* **Commit with a generated message**: `commit these changes with a message that summarizes what I did`
* **Open a pull request from a ticket**
  * Needs: your issue tracker added as a [claude.ai connector](/docs/en/mcp#use-mcp-servers-from-claude-ai) or [MCP server](/docs/en/mcp).
  * `find the ticket about the login timeout in our issue tracker and open a PR that implements it`
* **Draft release notes from git history**: `compare v2.3.0 to v2.4.0 and draft release notes grouped by feature, fix, and breaking change`
* **Write a CI workflow**: `write a GitHub Actions workflow that runs the tests and deploys to staging on every push to main`
* **Find and fix a failing test**: `the UserAuth test is failing, find out why and fix it`
* **Investigate a reported error**: `users are seeing 500 errors on /api/settings. investigate and tell me what is going on`
* **Fix a build error at the root**
  * Paste the error output into the prompt first, then send this:
  * `here is a build error. fix the root cause and verify the build succeeds`
* **Investigate a production incident**: `the checkout endpoint started returning 500s an hour ago. check the logs, recent deploys, and config changes, then tell me the most likely cause`
* **Diagnose from a console screenshot**
  * Paste, drag, or @-mention your screenshot, then send this:
  * `here is a screenshot of our Kubernetes dashboard. walk me through why this pod is failing and give me the exact commands to fix it`
* **Query logs in plain English**
  * Needs: your data warehouse or log store added as a [claude.ai connector](/docs/en/mcp#use-mcp-servers-from-claude-ai) or [MCP server](/docs/en/mcp).
  * `show me all failed logins for the auth service over the past 24 hours. write the query, run it, and tell me what stands out`
* **Analyze a data file**
  * Drag your file into the prompt, or replace the path below with an @-mention of your own:
  * `read @reports/q1-signups.csv, summarize the key patterns, and write the results to an HTML page with charts, then open it in my browser`
* **Generate variations from performance data**
  * Drag your file into the prompt, or replace the path below with an @-mention of your own:
  * `read @ads-performance.csv, find the underperforming headlines, and generate 20 new variations that stay under 90 characters`
* **Turn a recurring task into a skill**: `create a /precommit skill for this project that runs the linter and tests, then drafts a commit message`
* **Add a hook for repeat behavior**: `write a hook that runs prettier after every edit to a .ts or .tsx file`
* **Connect a tool with MCP**: `connect our error tracker via MCP so you can read its stack traces directly`
* **Capture what to remember for next time**: `summarize what we did this session and suggest what to add to CLAUDE.md`
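
To give a sense of what the **Add a hook for repeat behavior** prompt asks for, here is a minimal sketch of the logic such a hook might run. It assumes the hook receives the edit event as JSON with the edited path at `tool_input.file_path`, and that Prettier is available through `npx`. Check the hooks reference for the exact payload. The function names and sample paths are hypothetical.

```python
import json
import subprocess
from pathlib import Path
from typing import IO, List, Optional

FORMATTED_SUFFIXES = {".ts", ".tsx"}


def prettier_command(event: dict) -> Optional[List[str]]:
    """Hypothetical helper: return the command to run, or None to skip the file."""
    # Assumption: the edited path is at event["tool_input"]["file_path"].
    file_path = event.get("tool_input", {}).get("file_path")
    if not file_path or Path(file_path).suffix not in FORMATTED_SUFFIXES:
        return None
    # Assumption: Prettier is installed and reachable through npx.
    return ["npx", "prettier", "--write", file_path]


def run_hook(stream: IO[str]) -> int:
    """Hypothetical entry point: read one JSON event and format the file if needed."""
    command = prettier_command(json.load(stream))
    if command is None:
        return 0
    return subprocess.run(command, check=False).returncode


# Hypothetical events; these calls only build commands and don't run Prettier.
print(prettier_command({"tool_input": {"file_path": "src/app.tsx"}}))
# ['npx', 'prettier', '--write', 'src/app.tsx']
print(prettier_command({"tool_input": {"file_path": "README.md"}}))  # None
```

A real hook script would likely call `run_hook(sys.stdin)` in place of the two `print` lines. Keeping the file filter separate from the subprocess call lets you test it without running Prettier.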

## What makes these prompts work

The prompts above share a few patterns. Recognizing them helps you adapt any prompt here to your own task.

**Describe the outcome, not the steps.** Say what you want and let Claude find the files. The prompt below works without naming a single file path.

```text
add rate limiting to the public API and make sure existing tests still pass
```

**Give it a way to check its own work.** Ask Claude to run, test, compare, or verify in the same prompt so it iterates instead of stopping after one attempt. To check the finished change against the running app, run [`/verify`](/docs/en/skills#run-and-verify-your-app).

```text
write the migration, run it against the dev database, and confirm the schema matches
```
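
"Confirm the schema matches" works because it reduces to a check with a clear pass or fail result. The sketch below shows one way such a check could look, using an in-memory SQLite database as a stand-in for the dev database. The `users` table, its columns, the migration, and the helper names are all hypothetical.

```python
import sqlite3

# Hypothetical migration and the schema it should produce.
MIGRATION = "ALTER TABLE users ADD COLUMN last_login TEXT"
EXPECTED_COLUMNS = {"id": "INTEGER", "email": "TEXT", "last_login": "TEXT"}


def table_columns(conn: sqlite3.Connection, table: str) -> dict:
    """Hypothetical helper: map each column name to its declared type."""
    # PRAGMA table_info rows are (cid, name, type, notnull, dflt_value, pk).
    rows = conn.execute(f"PRAGMA table_info({table})").fetchall()
    return {row[1]: row[2] for row in rows}


def schema_diff(actual: dict, expected: dict) -> list:
    """Hypothetical helper: describe every missing, extra, or mistyped column."""
    names = sorted(set(actual) | set(expected))
    return [
        f"{name}: expected {expected.get(name)}, found {actual.get(name)}"
        for name in names
        if actual.get(name) != expected.get(name)
    ]


# Assumption: in-memory SQLite stands in for the dev database.
conn = sqlite3.connect(":memory:")
conn.execute("CREATE TABLE users (id INTEGER PRIMARY KEY, email TEXT)")

before = schema_diff(table_columns(conn, "users"), EXPECTED_COLUMNS)
conn.execute(MIGRATION)
after = schema_diff(table_columns(conn, "users"), EXPECTED_COLUMNS)
conn.close()

print(before)  # ['last_login: expected TEXT, found None']
print(after)  # []
```

A non-empty diff names what is still wrong, which gives Claude something specific to fix on the next attempt.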

**Point at a reference.** Name an existing file, test, or pattern to match so the new code is consistent with what you already have.

```text
add a settings page that follows the same layout as the profile page
```

**State the measurable target.** When the goal is performance or coverage, give the metric and threshold so completion is unambiguous.

```text
get the bundle size under 200KB and show me what you removed
```
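
A threshold like this can be turned into a small script that says whether the work is done. This minimal sketch assumes "bundle size" means the combined uncompressed size of the `.js` files in the build output and that 1 KB is 1,000 bytes. The file names, sizes, and helper names are hypothetical.

```python
import tempfile
from pathlib import Path

# Assumption: 1 KB = 1,000 bytes, measured before compression.
LIMIT_BYTES = 200 * 1000


def bundle_size(dist: Path) -> int:
    """Hypothetical helper: total bytes of all .js files under dist."""
    return sum(path.stat().st_size for path in dist.rglob("*.js"))


def under_budget(dist: Path, limit: int = LIMIT_BYTES) -> bool:
    """Hypothetical helper: True when the bundle is strictly under the limit."""
    return bundle_size(dist) < limit


# Hypothetical build output, created in a temporary directory.
with tempfile.TemporaryDirectory() as tmp:
    dist = Path(tmp)
    (dist / "main.js").write_bytes(b"x" * 150_000)
    (dist / "vendor.js").write_bytes(b"x" * 80_000)
    before = (bundle_size(dist), under_budget(dist))

    # Simulate trimming dependencies out of the vendor file.
    (dist / "vendor.js").write_bytes(b"x" * 30_000)
    after = (bundle_size(dist), under_budget(dist))

print(before)  # (230000, False)
print(after)  # (180000, True)
```

If your team measures gzipped size or only the entry chunk, say so in the prompt, since those choices change whether the target counts as met.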

**Give it the artifact.** Paste errors, logs, screenshots, and plan output directly into the prompt, or type `@` to reference a file. Claude then reads the source itself instead of your description of it.

```text
why is the build failing? @build.log
```
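
The same idea can apply outside an interactive session, where a script pastes the log in for you. This is a sketch, assuming the `claude` CLI is on your `PATH` and that its `-p` flag prints a response to a single prompt. The helper names, the 200-line cutoff, and the sample log are hypothetical.

```python
import subprocess


def build_prompt(question: str, log_text: str, max_lines: int = 200) -> str:
    """Hypothetical helper: append the last max_lines of the log, verbatim."""
    # Assumption: the relevant error is near the end of the log.
    tail = log_text.splitlines()[-max_lines:]
    return question + "\n\n--- build.log ---\n" + "\n".join(tail)


def ask_claude(prompt: str) -> str:
    """Hypothetical helper: send one prompt and return the printed response."""
    # Assumption: `claude -p` is available and authenticated on this machine.
    result = subprocess.run(
        ["claude", "-p", prompt], capture_output=True, text=True, check=True
    )
    return result.stdout


# Hypothetical log; this only builds the prompt and doesn't call the CLI.
sample_log = "step 1 ok\nstep 2 ok\nerror: step 3 failed"
prompt = build_prompt("why is the build failing?", sample_log, max_lines=2)
print(prompt)
```

Passing `prompt` to `ask_claude` would send the question with the raw log lines attached. Raise `max_lines` if the root cause tends to appear earlier in your logs.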

**Say how you want the answer.** Name the format, length, or audience so the explanation fits how you'll use it. To make a format the default for every response, set an [output style](/docs/en/output-styles).

```text
explain how the payment retry logic works as an HTML page with a diagram, then open it in my browser
```

For more on each pattern, see [best practices](/docs/en/best-practices).

## Where these come from

These prompts are based on patterns from published Anthropic resources:

* [Common workflows](/docs/en/common-workflows): step-by-step guides for the core tasks
* [Best practices](/docs/en/best-practices): prompting patterns and project setup
* [How Anthropic teams use Claude Code](https://claude.com/blog/how-anthropic-teams-use-claude-code): real workflows from engineering, product, design, and data teams, with deep dives on [legal](https://claude.com/blog/how-anthropic-uses-claude-legal), [marketing](https://claude.com/blog/how-anthropic-uses-claude-marketing), and [cybersecurity](https://claude.com/blog/how-anthropic-uses-claude-cybersecurity)
* [Scaling agentic coding guide](https://resources.anthropic.com/hubfs/Scaling%20agentic%20coding%20across%20your%20organization.pdf): the enterprise adoption guide

For video walkthroughs of these patterns, see the free [Claude Code in Action](https://academy.claude.com/courses/claude-code-in-action) course on [Claude Academy](https://academy.claude.com/).

## Related resources

Once a prompt works for your project, make it repeatable. Save it as a [skill](/docs/en/skills) so anyone on your team can run it as a `/command`, and record the conventions Claude learned in [CLAUDE.md](/docs/en/memory) so Claude starts every session with that context instead of relearning it. For larger or riskier changes, [plan mode](/docs/en/permission-modes#analyze-before-you-edit-with-plan-mode) shows you which files will change before any edits happen.
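
As a rough illustration of saving a prompt as a skill, the sketch below writes one for the `/precommit` example from the library. It assumes a project skill lives at `.claude/skills/<name>/SKILL.md` with `name` and `description` fields in YAML frontmatter; confirm the layout against the skills page. The `write_skill` helper and the instruction text are hypothetical.

```python
import json
import tempfile
from pathlib import Path


def write_skill(root: Path, name: str, description: str, instructions: str) -> Path:
    """Hypothetical helper: save a prompt as a project skill and return its path."""
    # Assumption: one directory per skill under .claude/skills/.
    skill_dir = root / ".claude" / "skills" / name
    skill_dir.mkdir(parents=True, exist_ok=True)

    # json.dumps quotes the description so colons in it don't break the YAML.
    content = (
        "---\n"
        f"name: {name}\n"
        f"description: {json.dumps(description)}\n"
        "---\n\n"
        f"{instructions}\n"
    )
    path = skill_dir / "SKILL.md"
    path.write_text(content, encoding="utf-8")
    return path


# A temporary directory stands in for your repository root.
with tempfile.TemporaryDirectory() as tmp:
    root = Path(tmp)
    path = write_skill(
        root,
        "precommit",
        "Run the linter and tests, then draft a commit message",
        "Run the linter and the tests. If both pass, draft a commit message.",
    )
    relative_path = path.relative_to(root).as_posix()
    saved = path.read_text(encoding="utf-8")

print(relative_path)  # .claude/skills/precommit/SKILL.md
```

Committing the resulting file to the repository is one way to share the skill with the rest of your team.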

If you're introducing Claude Code across a team, see [administration](/docs/en/admin-setup) for managed settings and policy, and [costs and usage](/docs/en/costs) for how this work is billed on your plan.