# Quickstart
Source: https://code.claude.com/docs/en/quickstart

Install Claude Code in your terminal, sign in, and use the CLI to explore your codebase and make your first code change.

This quickstart covers Claude Code in your terminal: installing the CLI, signing in from your first session, and using it for common development tasks in your own project.

## Before you begin

Make sure you have:

* A terminal or command prompt open
* A code project to work with
* A [Claude plan](https://claude.com/pricing?utm_source=claude_code&utm_medium=docs&utm_content=quickstart_prereq) that includes Claude Code, a [Claude Console](https://platform.claude.com/) account, or access through a [supported cloud provider](/docs/en/third-party-integrations)

> [!NOTE]
>
> These cases are covered on other pages:
>
> * **Never used a terminal before**: start with the [terminal guide](/docs/en/terminal-guide)
> * **Want Claude Code somewhere other than the terminal**: Claude Code is also available on the [web](https://claude.ai/code), as a [desktop app](/docs/en/desktop), in [VS Code](/docs/en/vs-code) and [JetBrains IDEs](/docs/en/jetbrains), and in CI/CD with [GitHub Actions](/docs/en/github-actions) and [GitLab](/docs/en/gitlab-ci-cd). See [all interfaces](/docs/en/overview#use-claude-code-everywhere).

## Step 1: Install Claude Code

To install Claude Code, open a terminal and run the command for your system. If you haven't used a terminal before, the [terminal guide](/docs/en/terminal-guide) shows how to open one and paste the command.

> [tab] Native Install (Recommended)
>
> **macOS, Linux, WSL:**
>
> ```bash theme={null}
> curl -fsSL https://claude.ai/install.sh | bash
> ```
>
> On Windows, your prompt shows `PS C:\` when you're in PowerShell and `C:\` without the `PS` when you're in CMD.
>
> **Windows PowerShell:**
>
> ```powershell theme={null}
> irm https://claude.ai/install.ps1 | iex
> ```
>
> **Windows CMD:**
>
> ```batch theme={null}
> curl -fsSL https://claude.ai/install.cmd -o install.cmd && install.cmd && del install.cmd
> ```
>
> The install command shows no progress while it downloads Claude Code. When the installer finishes, open a new terminal window and run `claude --version`. A working installation prints a version number.
>
> If the install or `claude --version` fails, the fix depends on the error:
>
> * **`command not found` or `not recognized` for `claude`**: see [Verify your PATH](/docs/en/troubleshoot-install#verify-your-path).
> * **`The token '&&' is not a valid statement separator`**: you're in PowerShell, so run the PowerShell command.
> * **`'irm' is not recognized as an internal or external command`**: you're in CMD, so run the CMD command.
> * **`syntax error near unexpected token '<'`, a `403`, or any other error**: see [Troubleshoot installation](/docs/en/troubleshoot-install#find-your-error) to match the error to a fix and for alternative install methods.
>
> [Git for Windows](https://git-scm.com/downloads/win) is recommended on native Windows so Claude Code can use the Bash tool. If Git for Windows is not installed, Claude Code uses PowerShell as the shell tool instead. WSL setups do not need Git for Windows.
>
> > [!NOTE]
> >
> > Native installations automatically update in the background to keep you on the latest version.

> [tab] Homebrew
>
> ```bash theme={null}
> brew install --cask claude-code
> ```
>
> Homebrew offers two casks. `claude-code` tracks the stable release channel, which is typically about a week behind and skips releases with major regressions. `claude-code@latest` tracks the latest channel and receives new versions as soon as they ship.
>
> > [!NOTE]
> >
> > Homebrew installations do not auto-update. Run `brew upgrade claude-code` or `brew upgrade claude-code@latest`, depending on which cask you installed, to get the latest features and security fixes.

> [tab] WinGet
>
> ```powershell theme={null}
> winget install Anthropic.ClaudeCode
> ```
>
> > [!NOTE]
> >
> > WinGet installations do not auto-update. Run `winget upgrade Anthropic.ClaudeCode` periodically to get the latest features and security fixes.

You can also install with [apt, dnf, or apk](/docs/en/setup#install-with-linux-package-managers) on Debian, Fedora, RHEL, and Alpine.
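
If you installed with Homebrew and don't remember which cask you chose, you can look it up before upgrading. This is a minimal sketch, assuming only one of the two casks is installed and that `brew list --cask` exits with a non-zero status for a cask you don't have. The function name `upgrade_claude_cask` is hypothetical.

```bash
# Hypothetical helper: upgrade whichever Claude Code cask is installed.
upgrade_claude_cask() {
  for cask in claude-code@latest claude-code; do
    # Assumption: "brew list --cask" fails when the cask is not installed.
    if brew list --cask "$cask" >/dev/null 2>&1; then
      brew upgrade "$cask"
      return  # pass along the exit status of "brew upgrade"
    fi
  done
  echo "No Claude Code cask is installed" >&2
  return 1
}
```

Paste the function into your shell, then run `upgrade_claude_cask`.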

To confirm the installation worked, run:

```bash theme={null}
claude --version
```

The command prints a version number followed by `(Claude Code)`.
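
To run the same check from a setup script, you can separate "not on your PATH" from "installed but printing something unexpected". This is a minimal sketch, assuming the version output contains `(Claude Code)` as described above. The function name `check_claude` is hypothetical.

```bash
# Hypothetical helper: report whether "claude" is installed and reachable.
check_claude() {
  # "command -v" fails when the shell cannot find the command.
  if ! command -v claude >/dev/null 2>&1; then
    echo "claude is not on your PATH; try a new terminal window" >&2
    return 1
  fi
  version=$(claude --version) || return 1
  # Assumption: a working install includes "(Claude Code)" in its output.
  case "$version" in
    *"(Claude Code)"*) echo "OK: $version" ;;
    *) echo "Unexpected version output: $version" >&2; return 1 ;;
  esac
}
```

Because the function returns a non-zero status on failure, a script can stop early with `check_claude || exit 1`.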

## Step 2: Start your first session

Open your terminal in any project directory and start Claude Code:

```bash theme={null}
cd /path/to/your/project
claude
```

Replace `/path/to/your/project` with the path to the project you want to work on.
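
If you'd rather practice somewhere disposable first, you can create a small throwaway project. This is a minimal sketch: the function name `make_scratch_project` and the files `main.sh` and `README.md` are hypothetical placeholders, not something Claude Code requires.

```bash
# Hypothetical helper: create a throwaway project and print its path.
make_scratch_project() {
  dir=$(mktemp -d) || return 1
  # Placeholder files so Claude has something to read and edit.
  printf '#!/bin/sh\necho "scratch project"\n' > "$dir/main.sh"
  printf '# Scratch project\n' > "$dir/README.md"
  # Initialize a repository only if Git is available.
  if command -v git >/dev/null 2>&1; then
    git -C "$dir" init -q
  fi
  echo "$dir"
}
```

Start a session in the new directory with `cd "$(make_scratch_project)" && claude`.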

Claude Code prompts you to log in on first use. For Claude subscription or Console accounts, follow the prompts to complete authentication in your browser. If the `ANTHROPIC_API_KEY` environment variable is set, Claude Code asks whether to use that key. If you approve it, Claude Code skips the login prompt.
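
To see which prompt to expect, you can check whether the variable is set without printing the key itself. This is a minimal sketch, assuming a first run with no stored login and no cloud provider configured. The function name `report_api_key` is hypothetical.

```bash
# Hypothetical helper: check for the key without revealing its value.
# Assumption: first run, no stored login, no cloud provider configured.
report_api_key() {
  # "${VAR:-}" expands to an empty string when the variable is unset.
  if [ -n "${ANTHROPIC_API_KEY:-}" ]; then
    echo "set: expect a prompt to approve the key"
  else
    echo "not set: expect the login prompt"
  fi
}
```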

You can log in using any of these account types:

* [Claude Pro, Max, Ultra, Team, or Enterprise](https://claude.com/pricing?utm_source=claude_code&utm_medium=docs&utm_content=quickstart_login) (recommended)
* [Claude Console](https://platform.claude.com/) (API access with prepaid credits)
* [Amazon Bedrock, Google Cloud's Agent Platform, or Microsoft Foundry](/docs/en/third-party-integrations) (enterprise cloud providers)
* A self-hosted [Claude apps gateway](/docs/en/claude-apps-gateway), if your organization runs one: your admin pre-configures the gateway URL, and `/login` opens directly on the **Cloud gateway** screen for you to sign in with corporate SSO

Claude Code stores your login, so later sessions start without asking you to sign in again. Learn more in [Credential Management](/docs/en/authentication#credential-management).

The Claude Code prompt appears with the version, current model, and working directory shown above it. Type `/help` for available commands or `/resume` to continue a previous conversation. To switch accounts later or re-authenticate, type `/login` inside the running session.

## Step 3: Ask your first question

Start with a broad question about your project:

```text wrap theme={null}
what does this project do?
```

Claude analyzes your files and summarizes the project. You can also ask more specific questions:

```text wrap theme={null}
what technologies does this project use?
```

```text wrap theme={null}
where is the main entry point?
```

```text wrap theme={null}
explain the folder structure
```

You can also ask Claude about its own capabilities:

```text wrap theme={null}
what can Claude Code do?
```

```text wrap theme={null}
how do I create custom skills in Claude Code?
```

```text wrap theme={null}
can Claude Code work with Docker?
```

> [!NOTE]
>
> Claude Code reads your project files as needed. You don't have to manually add context.
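
You can also ask these questions from your terminal with `claude -p`, which runs one query and exits, and collect the answers in a file. This is a minimal sketch, assuming you're already logged in and running it from your project directory. The function name `ask_overview` is hypothetical.

```bash
# Hypothetical helper: write one heading and answer per question to a file.
# Usage: ask_overview OUTPUT_FILE (the file is overwritten)
ask_overview() {
  out=$1
  : > "$out" || return 1
  for question in \
    "what does this project do?" \
    "what technologies does this project use?" \
    "where is the main entry point?" \
    "explain the folder structure"
  do
    printf '## %s\n\n' "$question" >> "$out"
    # Each "claude -p" call runs one query and exits; stop on the first failure.
    claude -p "$question" < /dev/null >> "$out" || return 1
    printf '\n' >> "$out"
  done
}
```

For example, `ask_overview /tmp/overview.md` keeps the notes outside your project so they don't show up as a change in Git.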

## Step 4: Make your first code change

Try a small task:

```text wrap theme={null}
add a hello world function to the main file
```

Claude Code finds the appropriate file and shows you the change. If it asks before making the change, select **Yes** to approve.

The session's [permission mode](/docs/en/permission-modes) sets which actions Claude can take without asking you first. Press `Shift+Tab` at any time to switch the permission mode of the session you're in.
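
Whichever mode you use, you can inspect the result yourself from a second terminal. This is a minimal sketch using standard Git commands, assuming your project is a Git repository. The function name `review_change` is hypothetical.

```bash
# Hypothetical helper: show what changed in the working tree (read-only).
# Assumption: the current directory is inside a Git repository.
review_change() {
  git status --short || return 1  # modified, staged, and untracked files
  git --no-pager diff             # unstaged edits to tracked files
}
```

`git status` is listed first because `git diff` doesn't show the contents of new, untracked files.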

## Step 5: Use Git with Claude Code

Claude Code makes Git operations conversational:

```text wrap theme={null}
what files have I changed?
```

```text wrap theme={null}
commit my changes with a descriptive message
```

You can also prompt for more complex Git operations:

```text wrap theme={null}
create a new branch called feature/quickstart
```

```text wrap theme={null}
show me the last 5 commits
```

```text wrap theme={null}
help me resolve merge conflicts
```
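
To confirm the outcome of these prompts, you can check the repository with plain Git. This is a minimal read-only sketch, assuming Git 2.22 or later for `git branch --show-current`. It isn't necessarily what Claude runs, and the function name `show_git_state` is hypothetical.

```bash
# Hypothetical helper: summarize branch, recent commits, and open conflicts.
# Assumption: Git 2.22 or later, run inside a repository with at least one commit.
show_git_state() {
  echo "Branch:"
  git branch --show-current || return 1
  echo "Last 5 commits:"
  git --no-pager log --oneline -n 5
  echo "Files with unresolved conflicts:"
  # The "U" filter selects unmerged paths.
  git --no-pager diff --name-only --diff-filter=U
}
```

An empty list under the last heading means Git has no unmerged files left.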

## Step 6: Fix a bug or add a feature

Describe what you want in natural language:

```text wrap theme={null}
add input validation to the user registration form
```

Or fix existing issues:

```text wrap theme={null}
there's a bug where users can submit empty forms - fix it
```
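
If a command already reproduces the bug, you can pass its output to Claude as the initial prompt with `claude "task"`. This is a minimal sketch, assuming the command exits with a non-zero status when it fails. The function name `fix_failing` and the 50-line limit are hypothetical choices.

```bash
# Hypothetical helper: run a command and, if it fails, start Claude with the output.
# Assumption: the command exits non-zero on failure.
fix_failing() {
  if output=$("$@" 2>&1); then
    echo "Command passed; nothing to fix"
    return 0
  fi
  # Keep only the last 50 lines so the prompt stays short (arbitrary limit).
  output=$(printf '%s\n' "$output" | tail -n 50)
  claude "This command failed: $*

$output

Find the cause and fix it."
}
```

For example, run `fix_failing npm test` if your project happens to use `npm test`; substitute your own test command otherwise.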

## Step 7: Try other common workflows

Try a few more prompts. You can ask Claude to refactor code, write tests, update documentation, or review your changes:

```text wrap theme={null}
refactor the authentication module to use async/await instead of callbacks
```

```text wrap theme={null}
write unit tests for the calculator functions
```

```text wrap theme={null}
update the README with installation instructions
```

```text wrap theme={null}
review my changes and suggest improvements
```
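
The review prompt can also run as a one-off query by piping a diff into `claude -p`. This is a minimal sketch, assuming your repository has at least one commit and that `claude -p` reads piped input as context for the prompt. The function name `review_diff` is hypothetical.

```bash
# Hypothetical helper: ask Claude to review uncommitted changes to tracked files.
review_diff() {
  # "git diff HEAD" covers both staged and unstaged edits.
  changes=$(git diff HEAD) || return 1
  if [ -z "$changes" ]; then
    echo "No changes to review"
    return 0
  fi
  # Assumption: "claude -p" uses standard input as context for the prompt.
  printf '%s\n' "$changes" | claude -p "review my changes and suggest improvements"
}
```

Checking for an empty diff first avoids sending a query when there is nothing to review.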

> [!TIP]
>
> Talk to Claude like you would a helpful colleague. Describe what you want to achieve, and it will help you get there.

## Essential commands

Here are the most important commands for daily use, grouped by where you run them.

### Shell commands

Run these from your terminal to start or resume Claude Code.

| Command | What it does | Example |
| - | - | - |
| `claude` | Start interactive mode | `claude` |
| `claude "task"` | Start interactive mode with an initial prompt | `claude "fix the build error"` |
| `claude -p "query"` | Run a one-off query, then exit | `claude -p "explain this function"` |
| `claude -c` | Continue the most recent conversation in the current directory | `claude -c` |
| `claude -r` | Resume a previous conversation | `claude -r` |

See the [CLI reference](/docs/en/cli-reference) for the complete list of shell commands.
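
These flags can be combined to ask a follow-up question without opening interactive mode. This is a minimal sketch, assuming `-c` and `-p` work together to continue the most recent conversation in the current directory and then exit. The function name `ask_with_followup` is hypothetical.

```bash
# Hypothetical helper: ask a question, then a follow-up in the same conversation.
# Usage: ask_with_followup "first question" "follow-up question"
ask_with_followup() {
  # Assumption: "-c -p" continues the most recent conversation, then exits.
  # "&&" skips the follow-up if the first query fails.
  claude -p "$1" && claude -c -p "$2"
}
```

For example: `ask_with_followup "where is the main entry point?" "what does it call first?"`. Because `-c` picks the most recent conversation in the directory, avoid starting another session there between the two calls.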

### Session commands

Run these inside Claude Code after it starts.

| Command | What it does | Example |
| - | - | - |
| `/clear` | Start a new conversation. Resume the previous one with `/resume`. | `/clear` |
| `/help` | Show available commands | `/help` |
| `/exit` or `Ctrl+D` twice | Exit Claude Code | `/exit` |

See the [commands reference](/docs/en/commands) for the complete list of session commands.

## Pro tips for beginners

These tips help you get better results from your first sessions. For more, see [best practices](/docs/en/best-practices) and [common workflows](/docs/en/common-workflows).

> [accordion] Be specific with your requests
>
> Instead of: "fix the bug"
>
> Try: "fix the login bug where users see a blank screen after entering wrong credentials"

> [accordion] Use step-by-step instructions
>
> Break complex tasks into steps:
>
> ```text wrap theme={null}
> 1. create a new database table for user profiles
> 2. create an API endpoint to get and update user profiles
> 3. build a webpage that allows users to see and edit their information
> ```

> [accordion] Let Claude explore first
>
> Before making changes, let Claude understand your code:
>
> ```text wrap theme={null}
> analyze the database schema
> ```
>
> Then ask for the change itself:
>
> ```text wrap theme={null}
> build a dashboard showing products that are most frequently returned by our UK customers
> ```

> [accordion] Save time with shortcuts
>
> * Type `/` to see the commands and skills available to you
> * Press `Tab` for command completion
> * Press `↑` for command history
> * Press `Shift+Tab` to cycle permission modes
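
For step-by-step requests you expect to reuse, you can keep the steps in a file and pass them as the initial prompt with `claude "task"`. This is a minimal sketch that reuses the user profile steps from the tips above. The names `steps_file` and `run_steps` are hypothetical.

```bash
# Hypothetical file holding a multi-step prompt.
steps_file=$(mktemp)
cat > "$steps_file" <<'EOF'
1. create a new database table for user profiles
2. create an API endpoint to get and update user profiles
3. build a webpage that allows users to see and edit their information
EOF

# Hypothetical helper: start interactive mode with a file's text as the prompt.
run_steps() {
  if [ ! -r "$1" ]; then
    echo "Cannot read $1" >&2
    return 1
  fi
  # The quotes pass all lines to Claude as a single argument.
  claude "$(cat "$1")"
}
```

Run `run_steps "$steps_file"` from your project directory to start the session.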

## What's next?

Now that you've learned the basics, explore more advanced features:

* [How Claude Code works](/docs/en/how-claude-code-works): understand the agentic loop, built-in tools, and how Claude Code interacts with your project
* [Best practices](/docs/en/best-practices): get better results with effective prompting and project setup
* [Common workflows](/docs/en/common-workflows): step-by-step guides for common tasks
* [Extend Claude Code](/docs/en/features-overview): customize with CLAUDE.md, skills, hooks, MCP, and more

See [advanced setup](/docs/en/setup) for installation options, manual updates, and uninstall instructions.

## Getting help

* **In Claude Code**: type `/help` or ask a "how do I" question
* **Documentation**: browse the other guides on this site
* **Courses**: take [Claude Code 101](https://academy.claude.com/courses/claude-code-101) and other free self-paced courses on [Claude Academy](https://academy.claude.com/)
* **Community**: join the [Discord server](https://www.anthropic.com/discord) for tips and support