# Continue local sessions from any device with Remote Control
Source: https://code.claude.com/docs/en/remote-control

Continue a local Claude Code session from your phone, tablet, or any browser using Remote Control. Works with claude.ai/code and the Claude mobile app.

Remote Control connects [claude.ai/code](https://claude.ai/code) or the Claude app for [iOS](https://apps.apple.com/us/app/claude-by-anthropic/id6473753684) and [Android](https://play.google.com/store/apps/details?id=com.anthropic.claude) to a Claude Code session running on your machine. Start a task at your desk, then pick it up from your phone on the couch or a browser on another computer.

Claude keeps running locally for the entire Remote Control session, so code execution and filesystem access stay on your machine. With Remote Control, you can:

* **Use your full local environment remotely**: your filesystem, [MCP servers](/docs/en/mcp), tools, and project configuration all stay available. At claude.ai/code, typing `@` autocompletes file paths from your local project.
* **Work from both surfaces at once**: the conversation and the progress of [subagents](/docs/en/sub-agents) and [dynamic workflows](/docs/en/workflows) stay in sync across all connected devices, so you can send messages from your terminal, browser, and phone interchangeably.
* **Send images and files from your phone or browser**: attach a photo or file in the Claude app or at claude.ai/code, with or without a caption. Claude sees attached photos directly as part of your message. Claude Code downloads other files to your machine and passes them to Claude as `@` file references.
* **Survive interruptions**: if your laptop sleeps or your network drops, Claude Code reconnects automatically when your machine comes back online, except in the cases under [Limitations](#limitations).

Unlike [cloud sessions](/docs/en/claude-code-on-the-web), which run on cloud infrastructure, Remote Control sessions run directly on your machine and interact with your local filesystem. The web and mobile interfaces are a window into that local session, so your computer has to stay on and the `claude` process has to keep running.

> [!NOTE]
>
> Remote Control is a Claude Code feature. For conversations in other Claude products, see the [Claude Help Center](https://support.claude.com).

## Requirements

Before using Remote Control, confirm that your environment meets these conditions:

* **Subscription**: available on Pro, Max, Ultra, Team, and Enterprise plans. API keys are not supported. On Team and Enterprise, an Owner must first enable the Remote Control toggle in [Claude Code admin settings](https://claude.ai/admin-settings/claude-code).
* **Custom roles**: if your Enterprise organization manages your access with [custom roles](https://support.claude.com/en/articles/13930452), your roles must give you both the cloud sessions permission and the **Claude Code remote control** permission. If either is missing, `/remote-control` shows [`Remote Control is disabled by your organization's policy`](#remote-control-is-disabled-by-your-organizations-policy). Ask an Owner to check your roles and add what's missing at [**Organization settings > Roles**](https://claude.ai/admin-settings/roles).
* **Authentication**: run `claude` and use `/login` to sign in through claude.ai if you haven't already. Without an eligible login, `claude remote-control` exits with an error, while `claude --remote-control` starts an interactive session with Remote Control off.
* **API endpoint**: Remote Control is not available in any of these configurations:
  * You use Amazon Bedrock, Google Cloud's Agent Platform, or Microsoft Foundry.
  * You point [`ANTHROPIC_BASE_URL`](/docs/en/env-vars) at a host other than `api.anthropic.com`, such as an [LLM gateway](/docs/en/llm-gateway) or proxy. Unset the variable to use Remote Control.
  * You sign in through an enterprise [Claude apps gateway](/docs/en/claude-apps-gateway).
* **Feature-flag evaluation**: if you set an [environment variable that turns off feature-flag evaluation](/docs/en/env-vars#features-that-need-feature-flag-fetching), Remote Control's availability depends on which variable you set:
  * If you set `CLAUDE_CODE_DISABLE_NONESSENTIAL_TRAFFIC` or [`CLAUDE_CODE_DISABLE_FEATURE_FLAGS`](/docs/en/env-vars#variables), Remote Control is unavailable. To use Remote Control, unset the variable wherever it's set: in your shell environment or in the `env` block of a [`settings.json` file](/docs/en/settings-reference#all-settings).
  * If you set only `DISABLE_TELEMETRY` or `DO_NOT_TRACK`, Remote Control stays available unless your organization requires [Trusted Devices](#trusted-devices). If it does, unset the variable to use Remote Control. Using Remote Control with either variable set requires Claude Code v2.1.283 or later, or v2.1.304 or later in the Claude Desktop app.
* **Workspace trust**: in a directory you haven't trusted yet, `claude remote-control` lists what trusting the directory turns on and asks `Trust <directory>? [y/N]` before it starts. Answering `y` saves the choice, except in your home directory. When standard input or output isn't a terminal, the command can't ask, so it exits with a [`Workspace not trusted`](/docs/en/errors#workspace-not-trusted-when-starting-remote-control) error.
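
The environment-variable conditions above can be checked before you start. The following is a minimal sketch: `rc_preflight` is a hypothetical helper, not part of Claude Code, and it reports any of these variables that has a value. Each variable's row in the [variables table](/docs/en/env-vars#variables) says which values turn feature-flag fetching off. It reads only your shell environment, so it misses values in a `settings.json` `env` block and doesn't check your plan, login, or cloud provider.

```bash
# Hypothetical helper: report shell variables that affect Remote Control.
rc_preflight() {
  local blocked=0 host

  if [ -n "${ANTHROPIC_BASE_URL:-}" ]; then
    host="${ANTHROPIC_BASE_URL#*://}" # drop the scheme
    host="${host%%[/:]*}"             # drop any port and path
    if [ "$host" != "api.anthropic.com" ]; then
      echo "blocked: ANTHROPIC_BASE_URL points at $host"
      blocked=1
    fi
  fi

  if [ -n "${CLAUDE_CODE_DISABLE_NONESSENTIAL_TRAFFIC:-}${CLAUDE_CODE_DISABLE_FEATURE_FLAGS:-}" ]; then
    echo "blocked: CLAUDE_CODE_DISABLE_NONESSENTIAL_TRAFFIC or CLAUDE_CODE_DISABLE_FEATURE_FLAGS is set"
    blocked=1
  fi

  # These two block Remote Control when Trusted Devices is required,
  # and using Remote Control with either set requires v2.1.283 or later.
  if [ -n "${DISABLE_TELEMETRY:-}${DO_NOT_TRACK:-}" ]; then
    echo "check: blocked if Trusted Devices is required or Claude Code is older than v2.1.283"
  fi

  return "$blocked"
}
```

For example, `rc_preflight && claude remote-control` starts the server only when the helper finds nothing blocking.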

## Start a Remote Control session

You can start a Remote Control session from the CLI, the [Claude Desktop app](/docs/en/desktop), or the VS Code extension. The CLI offers three invocation modes; the Desktop app and VS Code use the `/remote-control` command.

> [tab] Server mode
>
> In your project directory, run:
>
> ```bash
> claude remote-control
> ```
>
> `claude rc` is an alias for this command.
>
> Until you accept Remote Control's one-time confirmation, `claude remote-control` explains what it does and asks `Enable Remote Control? (y/n)` before starting the server. Answer `y` to accept and start the server. If you decline, Claude Code exits without starting the server and asks again the next time you run the command.
>
> The process stays running in your terminal in server mode, waiting for remote connections. It displays a URL you can use to [connect from another device](#connect-from-another-device), and you can press spacebar to show a QR code for quick access from your phone. While a remote session is active, the terminal shows connection status and tool activity.
>
> Pass any of these flags after `remote-control`:
>
> | Flag | Description |
> | - | - |
> | `--name "My Project"` | Set a custom session title visible in the session list at claude.ai/code. |
> | `--remote-control-session-name-prefix <prefix>` | Prefix for auto-generated session names when no explicit name is set. Defaults to your machine's hostname, producing names like `myhost-graceful-unicorn`. Set `CLAUDE_REMOTE_CONTROL_SESSION_NAME_PREFIX` for the same effect. |
> | `-c`, `--continue` | Bring back the session that the last server in this directory started with, instead of creating a new one. See [Resume sessions after stopping the server](#resume-sessions-after-stopping-the-server). Can't be combined with `--session-id`, `--spawn`, `--capacity`, or `--create-session-in-dir`. Requires Claude Code v2.1.200 or later. |
> | `--session-id <id>` | Bring back one session by its ID. See [Resume sessions after stopping the server](#resume-sessions-after-stopping-the-server). Can't be combined with `--continue`, `--spawn`, `--capacity`, or `--create-session-in-dir`. Requires Claude Code v2.1.200 or later. |
> | `--spawn <mode>` | How the server creates sessions. • `same-dir` (default when no mode is saved): sessions share one copy of your files, so their edits can conflict. • `worktree`: each on-demand session gets its own [git worktree](/docs/en/worktrees). Requires a git repository or a [`WorktreeCreate` hook](/docs/en/hooks#worktreecreate). • `session`: single-session mode. Serves exactly one session and rejects additional connections. Set at startup only. To save a default, see [Set the default spawn mode](#set-the-default-spawn-mode-for-a-project). |
> | `--capacity <N>` | Maximum number of concurrent sessions. Default is 32. Cannot be used with `--spawn=session`. |
> | `--[no-]create-session-in-dir` | Pre-create one session in the current directory when the server starts, so you have somewhere to type immediately. In `worktree` mode this session stays in the current directory while on-demand sessions get isolated worktrees. On by default. If you pass `--no-create-session-in-dir` to start with none, Claude Code archives the server's sessions when you stop it, so there's nothing to [resume](#resume-sessions-after-stopping-the-server). |
> | `--permission-mode <mode>` | Set the starting [permission mode](/docs/en/permission-modes), such as `acceptEdits`. Accepts `manual` as an alias for `default`; an unrecognized mode stops the server at startup and lists the valid modes. To set a project thread's permission mode, see [Run a thread on your own computer](/docs/en/claude-projects#run-a-thread-on-your-own-computer). |
> | `--settings <file>` | Apply a JSON settings file to the server's sessions, at the same [precedence](/docs/en/settings#settings-precedence) as `claude --settings`. Give a file path, not a JSON string. Requires Claude Code v2.1.321 or later. |
> | `--chrome` / `--no-chrome` | Turn [Chrome integration](/docs/en/chrome) on or off in the sessions the server creates, so Claude can use Chrome on your machine while you work from another device. Without either flag, the session the server pre-creates and any session you start yourself from claude.ai/code or the Claude app begin with Chrome off, even if you [enabled Chrome by default](/docs/en/chrome#enable-chrome-by-default). A session the server starts for one of your [project](/docs/en/claude-projects) threads follows that setting instead, except in `bypassPermissions` mode. Requires Claude Code v2.1.273 or later. |
> | `-d`, `--debug[=<filter>]` | Turn on debug logging for the server, optionally filtered by category. Pass a filter only in the `=` form, such as `--debug=bridge:api,bridge:work`. Requires Claude Code v2.1.282 or later. |
> | `--debug-file <path>` | Write debug logs to the given file. |
> | `--verbose` | Show detailed connection and session logs. |
> | `--sandbox`, `--no-sandbox` | Removed in v2.1.300. If you pass either flag, the server [exits with an error](/docs/en/errors#sandbox-is-not-supported-by-claude-remote-control) instead of starting. |
>
> If you pass a global `claude` flag before `remote-control`, or a wrapper script adds one, Claude Code doesn't carry the flag over to the sessions the server creates. Some flags, such as `--verbose` or `--model`, still let the server start. With any other flag, the server [doesn't start](/docs/en/errors#not-carried-over-to-the-sessions-remote-control-starts). To pass a settings file, put `--settings` after `remote-control`.
>
> To sandbox the sessions the server starts, turn on [sandboxing](/docs/en/sandboxing) in a settings file.
>
> To print the `remote-control` flags in your terminal, run `claude remote-control --help`. Before v2.1.302, if you didn't have an eligible sign-in, the command returned one of the errors under [Troubleshooting](#troubleshooting) instead.

> [tab] Interactive session
>
> To start a normal interactive Claude Code session with Remote Control enabled, use the `--remote-control` flag (or `--rc`):
>
> ```bash
> claude --remote-control
> ```
>
> Optionally pass a name for the session:
>
> ```bash
> claude --remote-control "My Project"
> ```
>
> You can type messages locally while the session is also available remotely.

> [tab] From an existing session
>
> If you're already in a Claude Code session and want to continue it remotely, use the `/remote-control` (or `/rc`) command:
>
> ```text
> /remote-control
> ```
>
> Pass a name as an argument to set a custom session title:
>
> ```text
> /remote-control My Project
> ```
>
> This starts a Remote Control session that carries over your current conversation history.
>
> Until you accept Remote Control's one-time confirmation, a dialog appears before `/remote-control` connects. Select **Enable Remote Control** to accept and connect. If you select **Never mind** or press Esc, Claude Code doesn't connect and asks again the next time you run `/remote-control`.
>
> The `--verbose` flag is not available with this command.

> [tab] VS Code
>
> In the [Claude Code VS Code extension](/docs/en/vs-code), type `/remote-control` or `/rc` in the prompt box.
>
> ```text
> /remote-control
> ```
>
> While Remote Control is on, Claude Code shows a **Remote Control** indicator in the prompt box footer. Once the session connects, click the indicator to go directly to the session, or find it in the session list at [claude.ai/code](https://claude.ai/code). Claude Code also posts the session URL in the conversation. To disconnect, run `/remote-control` again.
>
> Unlike the CLI command, the VS Code command does not accept a name argument or display a QR code. The session title is derived from your conversation history or first prompt.

> [tab] Desktop app
>
> In a local session or an [SSH session](/docs/en/desktop-ssh#continue-an-ssh-session-from-your-phone-or-browser) in the [Claude Desktop app's](/docs/en/desktop) Code tab, type `/remote-control` or `/rc` in the prompt box.
>
> ```text
> /remote-control
> ```
>
> Once the session connects, find it in the session list at [claude.ai/code](https://claude.ai/code). To disconnect, run `/remote-control` again.
>
> To turn Remote Control on for every session by default instead, see [Enable Remote Control for all sessions](#enable-remote-control-for-all-sessions).
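
If you launch server mode from a script, the flag rules in the server mode table can be sketched as a wrapper. `rc_server` is a hypothetical function, not part of Claude Code. It checks only the combinations the table lists as incompatible, and it reads `--spawn` in either the space-separated or the `=` form.

```bash
# Hypothetical wrapper: reject incompatible flag combinations, then pass
# every argument after `remote-control` so the server receives it.
rc_server() {
  local arg prev="" resume=0 shaping=0 capacity=0 single=0

  for arg in "$@"; do
    # `--spawn` may appear as `--spawn <mode>` or `--spawn=<mode>`.
    case "$arg" in
      -c | --continue | --session-id) resume=$((resume + 1)) ;;
      --spawn | --spawn=* | --create-session-in-dir) shaping=1 ;;
      --capacity) shaping=1 capacity=1 ;;
    esac
    # Detect single-session mode in either form.
    if [ "$arg" = "--spawn=session" ] ||
      { [ "$prev" = "--spawn" ] && [ "$arg" = "session" ]; }; then
      single=1
    fi
    prev="$arg"
  done

  if [ "$resume" -gt 1 ] || { [ "$resume" -eq 1 ] && [ "$shaping" -eq 1 ]; }; then
    echo "--continue or --session-id conflicts with another flag" >&2
    return 2
  fi
  if [ "$capacity" -eq 1 ] && [ "$single" -eq 1 ]; then
    echo "--capacity can't be used with --spawn=session" >&2
    return 2
  fi

  claude remote-control "$@"
}
```

For example, `rc_server --name "My Project" --spawn worktree --capacity 4` starts the server, while `rc_server --continue --spawn worktree` stops with an error before calling `claude`.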

### Check connection status

While Remote Control is connected, an interactive terminal session shows an `/rc` indicator that links to the session on claude.ai. Look for it in the footer. In [fullscreen rendering](/docs/en/fullscreen), scroll to the top of the conversation to find it. The indicator is hidden when the terminal is too narrow to fit it.

To see the session URL and a QR code for [connecting from another device](#connect-from-another-device), run `/remote-control` again to open the status panel. The panel also lets you disconnect Remote Control while your local session keeps running.

If the connection fails in an interactive session, the indicator changes to show the failure, and Claude Code shows the reason in a notification and adds it to the conversation. Run `/remote-control` to reconnect, unless the reason says the session changed somewhere else:

* **Another connection took over this session**: another device or Claude Code session has it now. Run `/remote-control` only if you want to take it back.
* **This session was ended or archived from another device or app**: run `/remote-control` only if you want the session back. Claude Code reopens an archived session.
* **The server no longer reports this session**: it may have been deleted from another device or app.

If `/remote-control` opens a dialog that says `Remote Control isn't connected.`, follow the step the dialog gives, such as running `/login` or selecting **Continue** and trying again.

### Start a new session from your phone or browser

To start a session on your computer from your phone or browser, first make a folder on that computer available:

* **Desktop app**: set the [Remote Control dropdown](/docs/en/desktop#choose-what-remote-control-does) to **Continue and start new sessions** or **Only start new sessions**. If you don't see the dropdown, use the terminal. If your folder isn't in the **Folders** list in Desktop's settings and you [trust it](/docs/en/permissions#project-allow-rules-and-workspace-trust), add the folder to the list. When you add a folder, Desktop marks it as trusted. Leave the app open.
* **Terminal**: run `claude remote-control` in the folder and leave it running.

With the computer awake, pick the folder on your other device and send your first message:

* **At [claude.ai/code](https://claude.ai/code)**: open the [environment selector](/docs/en/cloud-environments#configure-your-environment) and select your computer or folder under **Remote Control**, or your computer under **Other machines**. If you selected a computer, click the folder shown beside the selector to choose a different folder.
* **In the Claude app**: open the **Code** tab, tap your computer in the **Devices** list, and choose the folder.

### Connect from another device

Once a Remote Control session is active, you have a few ways to connect from another device:

* **Open the URL Claude Code displays** in any browser to go to [claude.ai/code](https://claude.ai/code).
* **Scan the QR code** shown alongside the URL to open it in the Claude app. With `claude remote-control`, press spacebar to toggle the QR code display.
* **Open [claude.ai/code](https://claude.ai/code) or the Claude app** and find the session by name in the session list. In the Claude mobile app, open the [Code tab](/docs/en/mobile#get-the-app) to reach the session list.

When you connect, the device shows any subagents and workflows the session already has running in the background. Stop one of them from the device, and Claude Code stops that task on your machine.

The remote session title is chosen in this order:

1. The name you passed to `--name`, `--remote-control`, or `/remote-control`
2. The title you set with `/rename`
3. The last meaningful message in existing conversation history
4. An auto-generated name like `myhost-graceful-unicorn`, where `myhost` is your machine's hostname or the prefix you set with `--remote-control-session-name-prefix`
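
The order above amounts to a first-match lookup. This is a rough model rather than Claude Code's implementation: `rc_title` is a hypothetical function, an empty argument stands for "not set", and the `graceful-unicorn` suffix is a fixed placeholder for the generated words.

```bash
# Hypothetical model of the title order.
# Arguments: explicit name, /rename title, last meaningful message, prefix.
rc_title() {
  local candidate
  for candidate in "$1" "$2" "$3"; do
    # The first non-empty candidate wins.
    if [ -n "$candidate" ]; then
      printf '%s\n' "$candidate"
      return 0
    fi
  done
  # Fallback: prefix (or hostname) plus a placeholder for the generated words.
  printf '%s-graceful-unicorn\n' "${4:-$(uname -n)}"
}

rc_title "" "Fix login bug" "Run the tests" # prints: Fix login bug
```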

If you didn't set an explicit name, Claude Code updates the title to reflect your prompt once you send one. When you rename a session from claude.ai or the Claude app, Claude Code also updates the local title shown in `claude --resume`.

If you don't have the Claude app yet, run `/mobile` inside Claude Code to show a QR code for [claude.ai/mobile](https://claude.ai/mobile), which opens the right app store for your phone.

### What connected devices see

A connected device shows the conversation in your terminal as it happens. These cases go beyond ordinary messages:

* **Compaction and `/clear`**: while Claude Code [compacts the conversation](/docs/en/context-window#what-survives-compaction), connected devices show the progress and then where the conversation was compacted. When you run `/clear`, the conversation resets on connected devices too.
* **Disconnecting after `/resume` or `/teleport`**: if the connected session has a [share link](/docs/en/share-sessions), or Claude Code can't check for one, Remote Control disconnects when either command opens another conversation. People with the link would otherwise see that conversation. To connect the new conversation, run `/remote-control` in your terminal. The share link check requires Claude Code v2.1.324 or later.
* **Switching conversations with `/resume`**: the connected device doesn't receive the switched-to conversation's title or earlier history, but new messages in both directions go to and from whichever conversation is open in your terminal. To work on the original conversation from the device again, run `/resume` in your terminal and switch back to it.
* **Pulling a session with `/teleport`**: when you pull a [cloud session](/docs/en/claude-code-on-the-web#from-cloud-to-terminal) into your terminal with `/teleport`, the connected device doesn't receive the pulled conversation's earlier history. New messages in both directions go to and from the pulled conversation, which is now the one open in your terminal.
* **Messages from your other sessions**: with [cross-session messaging](/docs/en/cross-session-messaging), the same connection carries messages between your own sessions on different machines.
* **Diff of your changes**: when the session's directory is in a git repository, a connected device's diff pane shows your changes. On a branch that split from the repository's default branch and has commits ahead of it, the pane shows the changes since the split, including your uncommitted edits.

  If the repository has a remote named `origin` and you're on the default branch or a branch that isn't ahead of it, the diff pane shows only your uncommitted changes.
* **Model**: when you pick a [model](/docs/en/model-config) from a connected device, Claude Code runs the session on that model. Requires Claude Code v2.1.238 or later. A model you pick from the device's model control applies to the current session only. When you send `/model <name>` from the device to an interactive session, Claude Code also sets your default for new sessions.
* **Effort level**: when you set the [effort level](/docs/en/model-config#adjust-effort-level) from a connected device, with `/effort` or the device's effort control, Claude Code applies it to the session on your machine. If you pinned a level with `CLAUDE_CODE_EFFORT_LEVEL`, the session keeps that level. Picking a level from the effort control requires Claude Code v2.1.234 or later on your machine.
* **Reconnecting after a connection failure**: run `/remote-control` to reconnect. If compaction rewrote the conversation or you switched conversations with `/resume` in the meantime, Claude Code archives the server session it was using. You can still find that session among your [archived sessions](/docs/en/claude-code-on-the-web#find-an-archived-session) at claude.ai/code.
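
To preview roughly what the diff pane shows, you can pick the same comparison point with plain git. This is a sketch, not how Claude Code computes the diff: `rc_diff_base` is a hypothetical helper, and it assumes the repository has an `origin` remote and a local default branch named `main` unless you pass another name.

```bash
# Hypothetical helper: print the commit to diff the working tree against.
# Assumption: the local default branch is `main` unless one is passed.
rc_diff_base() {
  local default_branch="${1:-main}" ahead

  # Count commits on HEAD that the default branch doesn't have.
  ahead=$(git rev-list --count "${default_branch}..HEAD") || return 1

  if [ "$ahead" -gt 0 ]; then
    git merge-base "$default_branch" HEAD # where the branch split off
  else
    git rev-parse HEAD # only uncommitted changes differ from this commit
  fi
}
```

Run `git diff "$(rc_diff_base main)"` to see the result. `git diff` leaves out untracked files, so its output can differ from the pane.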

### Fork a session from your browser

To try a different direction without interrupting a session, open it at [claude.ai/code](https://claude.ai/code) and select **Fork** in the session's menu, or fork from an earlier message in the transcript. The fork opens as a new session in your session list and continues the conversation from that point while the original keeps running. Forking requires Claude Code v2.1.277 or later on your machine.

Forking fails in some sessions, for example:

* A `claude remote-control` server started with `--spawn session` has room only for its one session, so it can't run a fork.
* Claude Code declines to fork a session hosted by the VS Code extension or another app built on the [Agent SDK](/docs/en/agent-sdk/overview).
* Claude Code can decline to fork a busy session. Fork again when it's idle.
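
To rule out the version requirement first, compare your installed version with v2.1.277. The helpers below are hypothetical, and the sketch assumes `claude --version` prints a dotted version number as its first word.

```bash
# Hypothetical helper: succeed when version $1 is at least version $2.
version_at_least() {
  # Sort numerically field by field; $2 sorts first (or ties) when $1 >= $2.
  [ "$(printf '%s\n%s\n' "$1" "$2" | sort -t. -k1,1n -k2,2n -k3,3n | head -n 1)" = "$2" ]
}

# Assumption: the first word of `claude --version` is the version number.
meets_fork_version() {
  version_at_least "$(claude --version | cut -d' ' -f1)" 2.1.277
}
```

Comparing field by field matters because a plain string comparison would rank `2.1.99` above `2.1.277`.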

### Enable Remote Control for all sessions

To auto-connect every interactive session to Remote Control, run `/config` inside Claude Code and set the **Enable Remote Control for all sessions** option to one of three values:

* **`on`**: connect automatically when an interactive session starts.
* **`off`**: turn auto-connect off in your user settings.
* **`default`**: clear your choice and follow your organization's admin default if one is set, otherwise Claude Code's own default. When the default that applies to you is on, Claude Code asks you in a terminal session before it turns auto-connect on. If you set `DISABLE_TELEMETRY` or `DO_NOT_TRACK`, see [Auto-connect with `DISABLE_TELEMETRY` or `DO_NOT_TRACK` set](#auto-connect-with-disable-telemetry-or-do-not-track).

The VS Code extension and the Desktop app also have an auto-connect setting:

* **VS Code extension**: **Enable Remote Control for all sessions** in the [command menu's](/docs/en/vs-code-settings#command-menu) Settings section.
* **Desktop app**: see [Control which sessions appear on your other devices](/docs/en/desktop#control-which-sessions-appear-on-your-other-devices).

To turn auto-connect on from settings instead, set [`remoteControlAtStartup`](/docs/en/settings-reference#remotecontrolatstartup) to `true`. For terminal sessions, the result depends on where you set the key:

* **User settings** (`~/.claude/settings.json`): auto-connect turns on unless a [higher-precedence source](/docs/en/settings#settings-precedence) sets `false`.
* **[MDM policy or managed settings file that Claude Code applies](/docs/en/managed-settings#how-claude-code-combines-managed-sources)**: auto-connect turns on, even for developers who chose `off`.
* **[Server-managed settings](/docs/en/server-managed-settings)**: if an administrator sets `true` only in these settings, developers who chose `off` keep auto-connect off. Before it turns auto-connect on, Claude Code asks developers who haven't chosen `on` or `off`. Requires Claude Code v2.1.339 or later.
* **Project or local settings** (`.claude/settings.json`, `.claude/settings.local.json`): Claude Code ignores a `true`, so you can't use a checked-in file to turn on Remote Control for everyone who opens the repository. It honors a `false` and turns auto-connect off for that repository, even over a managed `true`.
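
The rules above can be sketched as an ordered check. `rc_autoconnect` is a hypothetical model, not Claude Code's implementation. It assumes that `on` and `off` in `/config` correspond to `true` and `false` in user settings, that at most one of the two managed sources sets the key, and that no other source sets it.

```bash
# Hypothetical model of remoteControlAtStartup for terminal sessions.
# Each argument is `true`, `false`, or `unset`.
# Assumption: at most one of the mdm and server sources sets the key.
rc_autoconnect() {
  local project="$1" mdm="$2" server="$3" user="$4"

  if [ "$project" = false ]; then
    echo off # honored even over a managed true; a project true is ignored
  elif [ "$mdm" = true ]; then
    echo on # applies even to developers who chose off
  elif [ "$mdm" = false ] || [ "$server" = false ] || [ "$user" = false ]; then
    echo off
  elif [ "$user" = true ]; then
    echo on
  elif [ "$server" = true ]; then
    echo ask # the developer hasn't chosen on or off yet
  else
    echo default # falls back to the admin or Claude Code default
  fi
}

rc_autoconnect false true unset true # prints: off
```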

Auto-connect signs in with your own claude.ai account, so a session it starts appears only in your own account's Claude apps and grants no one else access.

#### Auto-connect with `DISABLE_TELEMETRY` or `DO_NOT_TRACK` set

With only `DISABLE_TELEMETRY` or `DO_NOT_TRACK` set, your sessions don't auto-connect through your organization's admin default or Claude Code's own default. If something else makes Remote Control unavailable for you, such as [`CLAUDE_CODE_DISABLE_FEATURE_FLAGS`](/docs/en/env-vars#variables) or an LLM gateway, start with [Requirements](#requirements) instead.

Before you turn auto-connect on with only `DISABLE_TELEMETRY` or `DO_NOT_TRACK` set, confirm that your Claude Code version meets the [requirement for these variables](#requirements). Then check whether your organization requires [Trusted Devices](#trusted-devices):

* **Not required**: turn on **Enable Remote Control for all sessions** in `/config`.
* **Required**: Remote Control isn't available while `DISABLE_TELEMETRY` or `DO_NOT_TRACK` is set. Unset whichever of the two variables you set. If your sessions still don't auto-connect, turn on **Enable Remote Control for all sessions** in `/config`.
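
If the variables come from your shell profile and you'd rather keep them for other tools, one option is to unset them for a single run. This is a minimal sketch: `claude_without_optouts` is a hypothetical name, and it assumes neither variable is also set in a `settings.json` `env` block, which the function doesn't touch.

```bash
# Hypothetical helper. The parentheses run the body in a subshell, so the
# variables stay set in the calling shell.
# Assumption: neither variable is also set in a settings.json env block.
claude_without_optouts() (
  unset DISABLE_TELEMETRY DO_NOT_TRACK
  claude "$@"
)
```

Running `claude_without_optouts --remote-control` starts a session with both variables unset, so the opt-outs they provide don't apply to that run.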

### Resume sessions after stopping the server

When you stop `claude remote-control` with Ctrl+C, the sessions it was serving stop responding from your phone or browser. As long as you weren't running another `claude remote-control` in the same directory and didn't start this one with `--no-create-session-in-dir`, Claude Code doesn't archive them. To bring them back, run one of these commands in the same directory:

* **`claude remote-control`**: serves your sessions again if you run it within 30 days of stopping the server, or within your [`cleanupPeriodDays`](/docs/en/settings-reference#cleanupperioddays) setting if that's shorter. If you first ran the server in this directory before Claude Code v2.1.323, the limit can still be about four hours. Once the server is running again, reconnect each session that shows as offline by opening it and sending a message.
* **`claude remote-control --continue`**: brings back only the session the server started with, and exits when that session ends. If this directory has no record, Claude Code uses the newest one from this repository's other git worktrees. You can use `--continue` for about four hours after the server stops.
* **`claude remote-control --session-id <id>`**: brings back only the session whose ID you pass, and exits when that session ends. The ID is the part of the session's URL at claude.ai/code between `/code/` and any `?`.

If you archived a session in the meantime, `--continue` and `--session-id` unarchive it on Claude Code v2.1.228 or later.
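
To pass `--session-id` without editing the URL by hand, you can trim it in the shell. In this sketch, both function names are hypothetical, and `example-id` and its query string are placeholders rather than a real session ID format.

```bash
# Hypothetical helper: print the part between `/code/` and any `?`.
rc_session_id() {
  local id="${1#*/code/}"     # drop everything through /code/
  printf '%s\n' "${id%%[?]*}" # drop the query string, if there is one
}

# Hypothetical helper: bring back one session from its URL.
rc_resume_url() {
  claude remote-control --session-id "$(rc_session_id "$1")"
}

# Placeholder URL, not a real session.
rc_session_id "https://claude.ai/code/example-id?x=1" # prints: example-id
```

Quote the URL when you pass it so the shell doesn't treat `?` as a wildcard.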

To bring back a session you left connected with `claude --remote-control` or `/remote-control`, resume the conversation where you started it:

* **Desktop app or VS Code**: if Remote Control is off after you resume, run `/remote-control` to reattach the conversation to its existing claude.ai session.
* **Terminal**: run `claude --continue` or `claude --resume`. For the permission mode that the resumed conversation starts in, see [permission mode on resume](/docs/en/sessions#permission-mode-on-resume). If Remote Control doesn't reconnect, see [Couldn't reconnect to your Remote Control session](#couldnt-reconnect-to-your-remote-control-session).

If you resume the conversation in a second terminal while the first still has Remote Control on, you see a `Remote Control not started here` notice. Run `/remote-control` in the second terminal to move Remote Control to it.

### Set the default spawn mode for a project

If `claude remote-control` prints a `Spawn mode` line with `saved for this folder` at startup, the server is starting in a spawn mode saved earlier for this project.

The saved mode comes from a choice you made in your own terminal. If `claude remote-control` asked `Spawn mode for this project:` there, Claude Code saved your answer: `1` for `same-dir` or `2` for `worktree`. If you pressed `w` while it ran, Claude Code saved the mode you switched to, even on a run you started with `--spawn same-dir` or `--spawn worktree`.

You can change the mode in two ways:

* To change the saved mode, press `w` in the server's terminal while it runs in `same-dir` or `worktree` mode. The server switches to the other mode. Switching requires a git repository or a `WorktreeCreate` hook.
* To use a different mode for one run, pass `--spawn <mode>`.
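
As a sketch of a one-run override, the hypothetical function below picks `worktree` inside a git working tree and `same-dir` elsewhere. It assumes you have no `WorktreeCreate` hook, which would also allow `worktree` mode outside git.

```bash
# Hypothetical helper: choose a spawn mode for this run only.
# Assumption: no WorktreeCreate hook is configured.
rc_serve_isolated() {
  local mode=same-dir
  # git prints `true` only inside a working tree.
  if [ "$(git rev-parse --is-inside-work-tree 2>/dev/null)" = true ]; then
    mode=worktree
  fi
  claude remote-control --spawn "$mode"
}
```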

## Connection and security

Your local Claude Code session makes outbound HTTPS requests only and never opens inbound ports on your machine. When you start Remote Control, it registers with the Anthropic API and polls for work. When you connect from another device, the server routes messages between the web or mobile client and your local session over a streaming connection.

Messages on that connection travel through the Anthropic API over TLS, with the same transport security as any Claude Code session. The connection uses multiple short-lived credentials, each scoped to a single purpose and expiring independently.
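
To check the outbound-only behavior on your own machine, you can list the TCP sockets a process is listening on. This sketch assumes `lsof` is installed, as it commonly is on macOS and Linux, and that you pass the process ID of your `claude` process. `listening_sockets` is a hypothetical name.

```bash
# Hypothetical helper: print one line per listening TCP socket for PID $1.
# Assumption: lsof is installed.
listening_sockets() {
  # -a ANDs the PID and socket filters; -nP keeps addresses and ports numeric.
  # lsof exits non-zero when nothing matches, so that case is not an error here.
  { lsof -nP -a -p "$1" -iTCP -sTCP:LISTEN 2>/dev/null || true; } |
    tail -n +2 # skip the header row
}
```

Empty output means `lsof` reported no listening TCP socket for that PID. The check covers only that process, so child processes such as local MCP servers or dev servers need their own check.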

While Remote Control is connected, the session transcript, including your messages, Claude's responses, and tool activity, is stored on Anthropic servers. The stored transcript keeps the conversation in sync across your devices and lets the session reconnect after a network drop. Execution and filesystem access stay on your machine, and stored transcripts are retained under the [Data usage](/docs/en/data-usage) policy.

### Remote Control availability

Organizations with [Zero Data Retention](/docs/en/zero-data-retention) enabled can't turn on Remote Control. Organizations with the [HIPAA configuration](/docs/en/hipaa-setup) applied can turn it on once they have the [unified HIPAA configuration](/docs/en/hipaa-setup#cloud-sessions-and-remote-control-under-the-hipaa-configuration). To turn Remote Control off, use the [`disableRemoteControl`](/docs/en/settings-reference#disableremotecontrol) setting.
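
The sketch below writes a settings file that contains only that key. It assumes `disableRemoteControl` takes the boolean `true`, and `write_disable_rc` is a hypothetical helper. Check the settings reference for which settings files honor the key.

```bash
# Hypothetical helper: create a settings file at the path in $1.
# Assumption: disableRemoteControl takes the boolean true.
write_disable_rc() {
  # Refuse to overwrite, so existing settings aren't lost.
  if [ -e "$1" ]; then
    echo "$1 already exists; add the key to it by hand" >&2
    return 1
  fi
  printf '{\n  "disableRemoteControl": true\n}\n' >"$1"
}
```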

## Trusted Devices

> [!NOTE]
>
> Trusted Devices is available on Pro, Max, Ultra, Team, and Enterprise plans and is off by default. On Team and Enterprise plans, an Owner turns it on for the organization. On Pro, Max, and Ultra plans, you turn on **Require trusted devices** yourself in your settings, on the Cowork or Account page.

Trusted Devices requires a verified device before you can view or steer Remote Control sessions from claude.ai, the Claude mobile apps, or Claude Desktop. The requirement applies to each member of your organization, or to you alone on a Pro, Max, or Ultra plan.

When the setting is on, interacting with a Remote Control session requires both of the following:

* **An enrolled device**: each browser, phone, or desktop app a member uses for Remote Control enrolls its own credential.
* **A recent sign-in**: the member's sign-in must be no more than 18 hours old, unless claude.ai accepts a [device-bound sign-in](#device-bound-sign-ins). To refresh their sign-in, members can sign in again or confirm presence with Face ID, Touch ID, Windows Hello, or a passkey. To confirm in a browser or the desktop app, they need a [passkey on their account](https://claude.ai/settings/account#passkey) that works on that device.
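
The two conditions combine as "enrolled, and either recent or device-bound". The function below is a hypothetical model of that rule, not the check claude.ai runs. Its arguments, the use of minutes, and the messages it prints are assumptions for illustration.

```bash
# Hypothetical model of the Trusted Devices rule.
# Arguments: enrolled (yes/no), sign-in age in minutes,
# device-bound sign-in accepted (yes/no).
rc_access() {
  local enrolled="$1" age_minutes="$2" bound="$3"
  local limit=$((18 * 60)) # 18 hours is 1080 minutes

  if [ "$enrolled" != yes ]; then
    echo "enroll this device"
  elif [ "$age_minutes" -le "$limit" ] || [ "$bound" = yes ]; then
    echo "allowed"
  else
    echo "refresh sign-in"
  fi
}

rc_access yes 1200 no # prints: refresh sign-in
```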

Biometric checks run on the device through the operating system or browser, using the same mechanism as passkey sign-in. Anthropic never receives or stores fingerprints, face data, or any other biometric information. Only the device's public key and basic metadata, such as display name, platform, and enrollment time, are stored.

The setting applies to Remote Control in Claude Code and to Computer access in [Cowork](https://claude.com/docs/cowork/overview). This page covers the Claude Code side. Regular Claude chat, Claude Code in the terminal, and API usage are unaffected.

### Enable Trusted Devices for a Team or Enterprise organization

An Owner can require trusted devices for every member of a Team or Enterprise organization with the **Require trusted devices** toggle. Before you turn it on, tell members how it affects their Remote Control sessions:

* **New sessions**: members need an [enrolled browser, phone, or desktop app](#what-members-see) to connect to a session that starts after the toggle is on.
* **Running sessions**: sessions that were already running aren't fully protected, and they can disconnect from Remote Control. Members who see the `Trusted devices now required` message [start a new Remote Control session](#trusted-devices-now-required).

After you tell members, go to [**Organization settings > Capabilities > Remote sessions**](https://claude.ai/admin-settings/capabilities) and turn on the **Require trusted devices** toggle.

### What members see

What a member sees depends on the device and on how recently they signed in. If claude.ai accepts a browser's [device-bound sign-in](#device-bound-sign-ins), the member might not be prompted in that browser.

* **First use on each device**: the member might be prompted to sign in again through your normal flow, including SSO if configured. That sign-in enrolls the device.
* **Day to day**: members with an enrolled device and a recent sign-in see no verification prompts. When the sign-in ages past 18 hours, the next Remote Control interaction shows a single Face ID, Touch ID, Windows Hello, or passkey prompt. In a browser or the desktop app, members without a passkey that works there sign in again instead. On a phone, members without biometrics also sign in again.
* **No platform authenticator**: in Claude Desktop, members without Face ID, Touch ID, or Windows Hello sign in again when prompted. In a browser, they can sign in again or use a hardware security key they already [added as a passkey](https://claude.ai/settings/account#passkey).
* **Enrollment without asking**: Claude Desktop and the mobile apps can enroll the device when the member signs in. A browser can enroll when the member opens a Remote Control session within minutes of signing in.
* **Enrollment email**: when a device enrolls, the member gets an email with the subject `Security alert: new trusted device added to your Claude account`. If the sign-in wasn't theirs, they should [revoke the device](#revoke-a-lost-or-stolen-device). Some browsers with a [device-bound sign-in](#device-bound-sign-ins) don't trigger the email.
* **In the terminal**: the machine running Claude Code receives its own credential automatically when the member signs in to the CLI.

### Device-bound sign-ins

Some browsers, such as Chrome, can tie a sign-in to a key stored on the computer, using Device Bound Session Credentials (DBSC). If claude.ai accepts that key for Trusted Devices, the member might not be prompted to sign in or enroll while the browser keeps proving it has the key:

* **Recent sign-in**: the member can keep working past 18 hours without confirming presence. The key doesn't show who is using the computer.
* **Enrollment**: the browser can enroll in the background for that sign-in. A browser enrolled this way might not appear in the member's [**Trusted devices** list](#manage-enrolled-devices) or trigger an enrollment email.

To end access for a browser enrolled in the background, the member logs it out from the **Where you're logged in** list in [account settings](https://claude.ai/settings/account).

### Manage enrolled devices

Members can review and revoke their own devices from account settings.

Open [claude.ai/settings/account](https://claude.ai/settings/account#trusted-devices) and find the **Trusted devices** section to see enrolled devices with their name, platform, and enrollment date. Removing a device revokes its credential immediately, and the device can re-enroll later. Credentials also expire on their own if not renewed, so an unused device drops off the trusted list automatically.

#### Revoke a lost or stolen device

For a lost or stolen device, the member selects **Log out of all devices** in [account settings](https://claude.ai/settings/account). They then sign in again and remove the device from the **Trusted devices** section if it's still listed.

If the member can't sign in, an admin can use **Sign out everywhere** in the admin console to revoke every session and enrolled device for that member. The member then re-enrolls the devices they still have.

## Remote Control vs cloud sessions

Remote Control and [cloud sessions](/docs/en/claude-code-on-the-web) both use the claude.ai/code interface. The key difference is where the session runs: Remote Control executes on your machine, so your local MCP servers, tools, and project configuration stay available. A cloud session executes on cloud infrastructure, Anthropic-managed by default.

Use Remote Control when you're in the middle of local work and want to keep going from another device. Use a cloud session when you want to start a task without any local setup, work on a repo you don't have cloned, or run multiple tasks in parallel. A [project](/docs/en/claude-projects) combines the two: its threads run in the cloud, and it uses Remote Control to [run a thread on your computer](/docs/en/claude-projects#run-a-thread-on-your-own-computer) when you ask for one there.

Claude Code offers several ways to work when you're not at your terminal. They differ in what triggers the work, where Claude runs, and how much you need to set up.

| Option | Trigger | Claude runs on | Setup | Best for |
| :- | :- | :- | :- | :- |
| [Remote Control](/docs/en/remote-control) | Start or drive a session from [claude.ai/code](https://claude.ai/code) or the Claude mobile app | Your machine (CLI, Desktop, or VS Code) | Run [`claude remote-control` or `/remote-control`](/docs/en/remote-control#start-a-remote-control-session) | Steering in-progress work from another device |
| [Channels](/docs/en/channels) | Push events from a chat app like Telegram or Discord, or your own server | Your machine (CLI) | [Install a channel plugin](/docs/en/channels#quickstart) or [build your own](/docs/en/channels-reference) | Reacting to external events like CI failures or chat messages |
| [Self-hosted environments](/docs/en/self-hosted-environments) | Start a [cloud session](/docs/en/claude-code-on-the-web) and pick your organization's environment | Your organization's infrastructure | [Deploy runners](/docs/en/self-hosted-environments-quickstart), on Team and Enterprise plans | Cloud sessions that must run inside your network |
| [SSH sessions](/docs/en/desktop-ssh) | Start a session from the **Code** tab in [Claude Desktop](/docs/en/desktop) and pick your remote machine | A machine that you can log in to with `ssh`, such as a dev box or a cloud VM | [Add an SSH connection](/docs/en/desktop-ssh#connect-to-a-remote-machine-and-start-a-session) | Code on a remote machine, or tasks that [can keep running](/docs/en/desktop-ssh#leave-a-task-running) after you close your laptop |
| [Scheduled tasks](/docs/en/scheduled-tasks) | Set a schedule | [CLI](/docs/en/scheduled-tasks), [Desktop](/docs/en/desktop-scheduled-tasks), or [cloud](/docs/en/routines) | Pick a frequency | Recurring automation like daily reviews |

## Mobile push notifications

When Remote Control is active, Claude can send push notifications to your phone.

A push can arrive when a long-running task finishes or when Claude needs a decision from you. You can also request a push in your prompt, for example `notify me when the tests finish`.

To set up mobile push notifications, keep [feature-flag fetching](/docs/en/env-vars#features-that-need-feature-flag-fetching) on and follow these steps:

1. Download the Claude app for [iOS](https://apps.apple.com/us/app/claude-by-anthropic/id6473753684) or [Android](https://play.google.com/store/apps/details?id=com.anthropic.claude).
2. Sign in with the same account and organization you use for Claude Code in the terminal.
3. Accept the notification permission prompt from the operating system.
4. In your terminal, run `/config` and enable **Push when Claude decides** for proactive notifications, **Push when actions required** for permission prompts and questions, or both.

If notifications don't arrive:

* If `/config` shows **No mobile registered**, open the Claude app on your phone so it can refresh its push token. The warning clears the next time Remote Control connects.
* On iOS, Focus modes and notification summaries can suppress or delay pushes. Check **Settings > Notifications > Claude**.
* On Android, aggressive battery optimization can delay delivery. Exempt the Claude app from battery optimization in system settings.

While you type in the connected terminal, Claude Code skips mobile push notifications. Outside server mode, you can also skip pushes for permission prompts and questions whenever you're at the machine: set the [`CLAUDE_CLIENT_PRESENCE_FILE`](/docs/en/env-vars) variable to the path of a marker file. Configure a screen-lock listener or similar tool to create the file when your screen unlocks and delete it when your screen locks.
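
One possible listener is sketched here for a Linux desktop. It assumes GNOME, which emits an `ActiveChanged` signal on the `org.gnome.ScreenSaver` D-Bus interface when the screen locks or unlocks. The marker path and function names are hypothetical, and other desktops need a different event source.

```bash theme={null}
# Hypothetical marker path. Claude Code needs the same value in its environment.
export CLAUDE_CLIENT_PRESENCE_FILE="${CLAUDE_CLIENT_PRESENCE_FILE:-$HOME/.claude-presence}"

# Hypothetical helper: read dbus-monitor output and keep the marker in sync.
sync_presence() {
  local line
  while IFS= read -r line; do
    case "$line" in
      *"boolean true"*)  rm -f "$CLAUDE_CLIENT_PRESENCE_FILE" ;;  # screen locked
      *"boolean false"*) touch "$CLAUDE_CLIENT_PRESENCE_FILE" ;;  # screen unlocked
    esac
  done
}

# Hypothetical helper. Assumption: GNOME's ScreenSaver interface is available.
watch_screen_lock() {
  # You're at the machine when you start the listener, so create the marker first.
  touch "$CLAUDE_CLIENT_PRESENCE_FILE"
  dbus-monitor --session \
    "type='signal',interface='org.gnome.ScreenSaver',member='ActiveChanged'" \
    | sync_presence
}
```

Run `watch_screen_lock &`, then start `claude` from the same shell so it inherits the variable.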

## Limitations

* **One remote session per interactive process**: outside server mode, each Claude Code instance supports one remote session at a time. Use [server mode](#start-a-remote-control-session) to run multiple concurrent sessions from a single process.
* **Local process must keep running**: Remote Control runs as a local process. If you close the terminal, quit the Desktop app or VS Code that runs the session on your machine, or otherwise stop the `claude` process, the session goes offline until you [bring it back](#resume-sessions-after-stopping-the-server). If you run `claude` from a terminal on a remote machine, start it inside `tmux` or `screen` to keep the session running after you disconnect from SSH.
* **Crashed sessions in server mode**: if a session served by `claude remote-control` crashes, send it a message from a connected device. Claude Code serves it again. Requires Claude Code v2.1.238 or later. If you started the server with `--spawn=session`, `--continue`, or `--session-id`, the server exits instead, so [restart it](#resume-sessions-after-stopping-the-server).
* **HTTP 403 refusals on a connected session**: once an interactive session is connected, Claude Code keeps retrying for up to three minutes when something between your machine and Anthropic's servers answers with HTTP 403, as can happen after a VPN or network change. If the refusals last longer, Claude Code disconnects, and the disconnect reason names what refused the connection: a network edge, or a proxy, VPN, or firewall on your own network.
* **Extended network outage**: if your machine is awake but can't reach the network, what you do next depends on the mode:
  * **Server mode**: Claude Code gives up after roughly 10 minutes and the `claude remote-control` process exits. To restart the server, see [Resume sessions after stopping the server](#resume-sessions-after-stopping-the-server).
  * **Interactive session**: keep working locally. Until your terminal shows a Remote Control failure, Claude Code keeps retrying and reconnects on its own when the network returns. If your terminal shows a failure, wait until the network is back, then follow [the steps to reconnect after a failure](#session-ended-elsewhere).
* **Attachments that don't download**: if a file you attach from your phone or browser can't be downloaded to your machine, Claude still receives your message and the files that were downloaded. In place of the missing files, Claude Code adds a note such as `[1 of 3 attachments did not arrive]` to the message.
* **Presence heartbeats failing**: if an interactive session disconnects with `could not reach the Remote Control server for about 30 minutes`, run `/remote-control` to reconnect.
* **Forwarded dialogs expire**: Claude Code keeps forwarded permission prompts and `AskUserQuestion` questions open until you answer them. Some other forwarded dialogs, such as the model-choice prompt shown after a safety refusal, close after five minutes by default, and Claude Code continues with the dialog's no-action default. Set [`dialogExpiry`](/docs/en/settings-reference#dialogexpiry) to adjust or disable the deadline. Requires Claude Code v2.1.224 or later.
* **Unanswered Fable usage-credits prompts can end the turn**: the [consent prompt](/docs/en/model-config#fable-and-usage-credits) can close at the [`dialogExpiry`](/docs/en/settings-reference#dialogexpiry) deadline. Claude Code then [ends the turn](/docs/en/errors#the-prompt-to-confirm-went-unanswered) without sending the request.
* **Some commands are local-only**: commands such as `/resume` and `/claude-api` don't work when you type them from mobile or web. Claude can still [load the `/claude-api` skill automatically](/docs/en/skills#work-on-claude-api-projects) there. The following work from mobile and web:
  * Text-output commands: `/compact`, `/clear`, `/context`, `/usage`, `/exit`, `/usage-credits`, `/recap`, and `/reload-plugins`. The `/exit` and `/reload-plugins` commands work only when the session runs in an interactive terminal.
  * `/model`, `/effort`, `/fast`, `/color`, and `/rename`: pass the value as an argument, for example `/model sonnet` or `/effort high`. From mobile and web, `/model` and `/effort` take the argument in place of the terminal picker or slider.
  * `/fast on`: if the session runs in server mode or the Desktop app, use the **Fast mode** switch in the model menu at claude.ai/code instead. Check the [cost](/docs/en/fast-mode#understand-the-cost-tradeoff) first, since the switch applies right away. The switch requires the session to run Claude Code v2.1.340 or later.
  * `/mcp`: from the mobile app, returns a text summary of server status instead of opening the picker. On the web, `/mcp` on its own opens a directory of [claude.ai connectors](/docs/en/mcp#use-mcp-servers-from-claude-ai) instead of returning the summary. The `reconnect`, `enable`, and `disable` [subcommands](/docs/en/commands#all-commands) work from both when the session runs in an interactive terminal. `/mcp reconnect` with no server name retries every server that has failed or needs authentication. To authorize a claude.ai connector without the picker, see [Authorize a connector again from your shell](#authorize-a-connector-again-from-your-shell).
  * `/config`: from the mobile app, pass `key=value` to set a setting, or run it with no argument to list the keys you can set. On the web, `/config` opens **Settings > Code** instead.
  * If you're a Team or Enterprise member without billing access, `/usage-credits` from mobile or web doesn't send a [usage-credits request to your admin](/docs/en/costs#add-usage-credits-to-your-subscription). Sending requires a confirmation that appears only in the interactive CLI, so the command tells you to run it there instead.
  * `/autocompact`, from v2.1.221: pass the window size as an argument, for example `/autocompact 500k`.
  * `/advisor`, from v2.1.260: pass the model as an argument, for example `/advisor opus`, or pass `off` to turn the advisor off.
  * `/output-style`, from v2.1.269: pass the style name as an argument, for example `/output-style concise`, or run it with no argument to list the styles. From mobile and web, you can list and select only [built-in styles](/docs/en/output-styles#built-in-output-styles). To use a [custom style](/docs/en/output-styles#create-a-custom-output-style), select it in the session itself.
  * `/focus`, from v2.1.281: pass `on` or `off` as an argument, for example `/focus on`, or run it with no argument to toggle the [focus view](/docs/en/commands#all-commands). Both forms apply to the current session only and leave your saved selection unchanged.
  * `/plan` and `/subtask`, from v2.1.345 with [feature-flag fetching](/docs/en/env-vars#features-that-need-feature-flag-fetching) on: pass the task as an argument, for example `/plan fix the auth bug`.
  * [`/autofix-pr`](/docs/en/claude-code-on-the-web#auto-fix-pull-requests), from v2.1.345 with feature-flag fetching on: select **Start auto-fix** when the app asks, then give your instructions in the cloud session that starts.
  * [`/ultrareview`](/docs/en/ultrareview), from v2.1.345 with feature-flag fetching on: select **Run ultrareview** when Claude Code asks.
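
You can handle two of these limits from your shell: keeping the process alive after you disconnect from SSH, and checking a minimum version. The following sketch assumes `tmux` is installed and that `claude --version` prints the bare version number as its first word. The function names and the `tmux` session name are hypothetical.

```bash theme={null}
# Hypothetical helper: run the server in a detached tmux session
# (hypothetical name "remote-control") so it outlives your SSH connection.
start_server_in_tmux() {
  tmux new-session -d -s remote-control -c "$1" 'claude remote-control'
}

# Hypothetical helper: succeed when version $1 is at least version $2.
# Sorts both x.y.z versions numerically and checks that $2 comes first.
version_at_least() {
  [ "$(printf '%s\n%s\n' "$1" "$2" | sort -t. -k1,1n -k2,2n -k3,3n | head -n 1)" = "$2" ]
}

# Hypothetical helper. Assumption: the version is the first word of the output.
claude_at_least() {
  local have
  have=$(claude --version | cut -d' ' -f1)
  version_at_least "$have" "$1"
}
```

For example, `start_server_in_tmux "$PWD"` starts the server in the current folder, and `tmux attach -t remote-control` returns you to it. `claude_at_least 2.1.281` succeeds when the installed version meets the minimum listed for `/focus`.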

## Authorize a connector again from your shell

When a claude.ai connector needs authentication in a session you drive over Remote Control, the `/mcp` panel isn't available from the mobile app or the web. Get the authorization link from a terminal on the machine where the session runs, then open the link on the device you're using. You can't run the command from the mobile app or the web. A line you send from there that starts with `!` goes to Claude as a message and doesn't run in [shell mode](/docs/en/interactive-mode#shell-mode-with-prefix).

**1. Get the authorization link**

In a terminal on the machine where the session runs, such as over SSH, run `claude mcp login` with the connector's name in quotes. A connector's name starts with `claude.ai`, such as `claude.ai Slack` for the Slack connector. The following command gets the link for the Slack connector:

```bash theme={null}
claude mcp login "claude.ai Slack" --no-browser
```

The command prints a claude.ai link and exits. Open the link in your browser and finish authorizing on claude.ai. The `--no-browser` flag keeps the command from opening a browser on that machine, which might not be the device you're using.
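
If you run the command in a single SSH call, the quotes around the connector name have to reach the remote shell, because the name contains a space. A minimal sketch, assuming `claude` is on the remote machine's non-interactive `PATH` and the name contains no quotes, `$`, or backticks. The function name is hypothetical.

```bash theme={null}
# Hypothetical helper: print a connector's authorization link from a remote machine.
# Assumption: claude is on the remote PATH for non-interactive SSH commands.
connector_login_link() {
  local host="$1" connector="$2"
  # The escaped quotes keep the name as one argument in the remote shell.
  ssh "$host" "claude mcp login \"$connector\" --no-browser"
}
```

For example, `connector_login_link devbox "claude.ai Slack"`, where `devbox` is a hypothetical SSH host.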

**2. Use the connector in a session**

Start a new session, or reconnect the connector in the session that's already running:

* **New session**: a session you start after authorizing connects to the connector without any further step.
* **Running session**: run `/mcp reconnect` with the same name and no quotes, at the Claude Code prompt or from the mobile app or the web. To check that your session accepts the command from there, see the `/mcp` entry under [which commands work from mobile and web](#limitations).

The following command reconnects the Slack connector:

```text theme={null}
/mcp reconnect claude.ai Slack
```

In the terminal, Claude Code says it reconnected to `claude.ai Slack`. From the mobile app or the web, the reply is `Reconnected "claude.ai Slack".`

## Troubleshooting

### "Remote Control disconnected" or "Can't reach"

At [claude.ai/code](https://claude.ai/code) or in the Desktop app, **Remote Control disconnected** or a **Can't reach** message means your browser or app lost contact with Claude Code on your computer. Neither message tells you whether Claude or a subagent you were watching is still working on your computer. On that computer, check the state Claude Code is in and follow the matching step to reconnect:

* **An interactive session shows `Remote Control disconnected`**: follow [the reconnect steps for the reason that line gives](#session-ended-elsewhere)
* **Claude Code is running and shows no failure**: an interactive session reconnects by itself once the machine is awake and online, so you don't need to act. If you used `claude remote-control`, see **Extended network outage** under [Limitations](#limitations)
* **Claude Code isn't running**: [start it again and bring the session back](#resume-sessions-after-stopping-the-server)

### "Remote Control requires a claude.ai subscription"

You're not signed in with a claude.ai account, or another credential is taking precedence over your login. The message takes one of these forms:

* Signed out, from `/remote-control`: `Remote Control requires a claude.ai subscription.` or `/remote-control requires a claude.ai subscription.`
* Signed out, from `claude remote-control`: `You must be logged in to use Remote Control. Remote Control is only available with claude.ai subscriptions.`
* Signed in, but an API key or token is in use: `Remote Control requires claude.ai subscription auth.` followed by the credential in use, such as `ANTHROPIC_API_KEY is set, so this session is using API-key auth`. An `apiKeyHelper` setting and `ANTHROPIC_AUTH_TOKEN` are named the same way.

In your shell, run `claude auth login`. If the message names another credential, remove it and restart Claude Code:

* **`ANTHROPIC_API_KEY` or `ANTHROPIC_AUTH_TOKEN`**: remove it wherever it's set, in your shell environment or the [`env` block](/docs/en/settings-reference#env) of a settings file
* **`apiKeyHelper`**: remove that setting
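
To find where one of these credentials is set, you can check your environment and settings files together. This sketch does a plain text match rather than parsing JSON, and it prints names only, never values. The function name is hypothetical.

```bash theme={null}
# Hypothetical helper: report where a competing credential is set.
# Arguments: the settings files to search.
find_auth_overrides() {
  local name file key
  for name in ANTHROPIC_API_KEY ANTHROPIC_AUTH_TOKEN; do
    # printenv succeeds only when the variable is exported.
    if printenv "$name" > /dev/null; then
      echo "environment: $name"
    fi
  done
  for file in "$@"; do
    [ -f "$file" ] || continue
    for key in ANTHROPIC_API_KEY ANTHROPIC_AUTH_TOKEN apiKeyHelper; do
      # Text match on the quoted key name.
      if grep -q "\"$key\"" "$file"; then
        echo "$file: $key"
      fi
    done
  done
}
```

From your project folder, `find_auth_overrides ~/.claude/settings.json .claude/settings.json .claude/settings.local.json` covers the usual user and project settings paths.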

### "Remote Control requires a full-scope login token"

You're authenticated with a long-lived token from `claude setup-token` or the `CLAUDE_CODE_OAUTH_TOKEN` environment variable. These tokens can't establish Remote Control sessions. Remove `CLAUDE_CODE_OAUTH_TOKEN` from your shell environment or the `env` block of your [settings file](/docs/en/settings-reference#env), run `claude auth login`, then restart Claude Code.
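
Unsetting the variable affects only the current shell, so a startup or settings file can bring it back. A minimal sketch of the steps, with a hypothetical function name, that also lists the files you still need to edit:

```bash theme={null}
# Hypothetical helper: drop the long-lived token, then sign in again.
# Arguments: files that might set the variable again.
login_with_full_scope() {
  unset CLAUDE_CODE_OAUTH_TOKEN
  # List files that mention the variable. /dev/null keeps grep from
  # reading standard input when you pass no files.
  grep -ls CLAUDE_CODE_OAUTH_TOKEN "$@" /dev/null || true
  claude auth login
}
```

For example, run `login_with_full_scope ~/.bashrc ~/.zshrc ~/.claude/settings.json`, adjusting the paths to your setup, and remove the variable from each file it lists.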

### "Unable to determine your organization for Remote Control eligibility"

Your cached account information is stale or incomplete. Run `claude auth login` to refresh it.

### "Remote Control isn't enabled for this account"

Claude Code checked Remote Control availability for the account you're signed in with and found it turned off. The usual cause is cached entitlements that are out of date after a plan change. Run `claude auth logout` and then `claude auth login` to refresh them, and update Claude Code if you're on an old version.

Run `claude doctor` to see which individual eligibility check failed.
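
These commands can be run one after another from a single function. The function name is hypothetical.

```bash theme={null}
# Hypothetical helper: refresh cached entitlements, then recheck eligibility.
refresh_entitlements() {
  claude auth logout
  claude auth login
  claude doctor
}
```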

Before v2.1.239, this message read "Remote Control is not yet enabled for your account".

### "Couldn't verify Remote Control eligibility"

Claude Code couldn't reach the feature-flag service to check whether Remote Control is enabled for your account, typically because you're offline or a proxy is blocking the request. Retry once you have network access, or run `claude doctor` for details. The related message "Couldn't verify your organization's Remote Control policy" means Claude Code hit an error reading that policy. The same fix applies.

### "Remote Control requires feature-flag evaluation"

An [environment variable](/docs/en/env-vars#features-that-need-feature-flag-fetching) that turns off feature-flag evaluation is set, and the full message names the variable Claude Code found. Before v2.1.154, the same configuration produces "Remote Control is not yet enabled for your account" instead. What to do depends on the variable the message names:

* **`CLAUDE_CODE_DISABLE_NONESSENTIAL_TRAFFIC`, `CLAUDE_CODE_DISABLE_FEATURE_FLAGS`, or `DISABLE_GROWTHBOOK`**: unset the variable wherever it's set, in your shell environment or in the `env` block of a [`settings.json` file](/docs/en/settings-reference#all-settings).
* **`DISABLE_TELEMETRY` or `DO_NOT_TRACK`**: on a Pro, Max, Ultra, Team, or Enterprise plan with `CLAUDE_CODE_DISABLE_FEATURE_FLAGS` and `DISABLE_GROWTHBOOK` unset, Remote Control stays available with these variables set, unless your organization requires [Trusted Devices](#trusted-devices). If it does, unset the variable wherever it's set to use Remote Control. On v2.1.154 through v2.1.282, you see this message with either variable set, so update Claude Code to a version that meets the [requirement for these variables](#requirements).
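
To test whether your shell environment is the cause before you edit any files, you can start one session with these variables removed. This sketch, with a hypothetical function name, also drops your telemetry opt-outs for that run, and it doesn't override values in a settings file's `env` block.

```bash theme={null}
# Hypothetical helper. The parentheses run the body in a subshell,
# so the variables stay set in your own shell afterward.
remote_control_without_flag_vars() (
  unset CLAUDE_CODE_DISABLE_NONESSENTIAL_TRAFFIC \
    CLAUDE_CODE_DISABLE_FEATURE_FLAGS DISABLE_GROWTHBOOK \
    DISABLE_TELEMETRY DO_NOT_TRACK
  claude --remote-control
)
```

If Remote Control starts this way, remove the named variable from the shell startup file that sets it.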

### "Remote Control is only available when using Claude via api.anthropic.com"

The session isn't talking to the Anthropic API directly, which Remote Control requires. This happens on Amazon Bedrock, Google Cloud's Agent Platform, and Microsoft Foundry. It also happens when [`ANTHROPIC_BASE_URL`](/docs/en/env-vars) points at a host other than `api.anthropic.com`, such as an [LLM gateway](/docs/en/llm-gateway) or proxy, even if you sign in with claude.ai. See the [error reference](/docs/en/errors#remote-control-requires-the-anthropic-api) for the full cause list.

The message names what routed the session away from the Anthropic API, such as `CLAUDE_CODE_USE_BEDROCK` or a custom `ANTHROPIC_BASE_URL`. If you have an eligible claude.ai login, unset the named variable, remove it from the `env` key in [settings](/docs/en/settings) if you set it there, and restart the session.
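
You can check the two variables named here from your shell. This sketch covers only those two, reports `CLAUDE_CODE_USE_BEDROCK` when it has a value, and doesn't read settings files. The function name is hypothetical.

```bash theme={null}
# Hypothetical helper: report which variable can route traffic away from the API.
check_api_route() {
  local url="${ANTHROPIC_BASE_URL:-https://api.anthropic.com}" host
  host="${url#*://}"   # drop the scheme
  host="${host%%/*}"   # drop the path
  host="${host%%:*}"   # drop the port
  if [ -n "${CLAUDE_CODE_USE_BEDROCK:-}" ]; then
    echo "CLAUDE_CODE_USE_BEDROCK is set"
  elif [ "$host" != "api.anthropic.com" ]; then
    echo "routed by ANTHROPIC_BASE_URL to $host"
  else
    echo "neither variable reroutes this shell"
  fi
}
```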

### "Remote Control is disabled by your organization's policy"

A policy blocks Remote Control. Check these causes in order:

* **The error mentions `disableRemoteControl`**: remove the key from your settings files. If it's in [managed settings](/docs/en/managed-settings), ask your administrator. Changing your sign-in or the organization toggle won't help.
* **Your claude.ai plan is Pro, Max, or Ultra**: Claude Code is still signed in under a Team or Enterprise organization from an earlier login, so it checks that organization's Remote Control policy. Run `/status` to see which plan and organization your sign-in uses. Run `claude auth logout` then `claude auth login` to sign in again under your current plan.
* **The message doesn't say to contact your organization admin**: with the [HIPAA configuration](/docs/en/hipaa-setup) applied, Remote Control is off by default, and an Owner can turn it on once the unified HIPAA configuration is applied. Before v2.1.267, this case showed "Remote Control isn't available for your organization due to its compliance policy" instead.
  * **To check**: run `/status` and look for `HIPAA` on the `Organization configuration` line
  * **To turn it on**: ask an Owner to follow [Cloud sessions and Remote Control under the HIPAA configuration](/docs/en/hipaa-setup#cloud-sessions-and-remote-control-under-the-hipaa-configuration), then restart Claude Code
* **Remote Control works for others in your organization but not for you**: if your Enterprise organization manages your access with [custom roles](https://support.claude.com/en/articles/13930452), your roles can be the cause. Remote Control needs both the cloud sessions permission and the **Claude Code remote control** permission. Ask an Owner to check whether your roles include both and add what's missing at [**Organization settings > Roles**](https://claude.ai/admin-settings/roles).
* **An Owner sees a [Zero Data Retention](/docs/en/zero-data-retention) banner in [admin settings](https://claude.ai/admin-settings/claude-code)**: Remote Control isn't available for your organization, and an Owner can't turn it on.
* **Otherwise, an Owner hasn't enabled it for your organization**: Remote Control is off by default on Team and Enterprise plans. An Owner can enable it at [claude.ai/admin-settings/claude-code](https://claude.ai/admin-settings/claude-code) by turning on the **Remote Control** toggle. This toggle is a server-side organization setting.
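
For the first cause, you can search your own settings files for the key. This sketch does a plain text match on the files you pass it, and the function name is hypothetical.

```bash theme={null}
# Hypothetical helper: list the given files that contain the key.
find_disable_key() {
  local matches
  # -s hides errors for missing files. /dev/null keeps grep off standard input.
  matches=$(grep -ls '"disableRemoteControl"' "$@" /dev/null || true)
  if [ -n "$matches" ]; then
    echo "$matches"
  else
    echo "key not found in the given files"
  fi
}
```

For example, `find_disable_key ~/.claude/settings.json .claude/settings.json .claude/settings.local.json` searches the usual user and project settings paths. If the error mentions the key but none of your files contain it, managed settings are the likely source.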

Before v2.1.281, this message also appeared when Claude Code hadn't loaded your organization's policy on this machine, for example after starting offline. Later versions report that state as [`Couldn't verify your organization's policy for remote control`](#couldnt-verify-your-organizations-policy-for-remote-control) instead.

### "Remote Control was turned off by your organization's policy"

Your organization's policy stopped allowing Remote Control while a session was connected, so Claude Code disconnected it. What happens to the session depends on how you started Remote Control:

* **With `/remote-control`, `claude --remote-control`, or [auto-connect](#enable-remote-control-for-all-sessions)**: the session keeps running without Remote Control, and Claude Code archives it at claude.ai
* **With `claude remote-control`**: the server stops and archives the sessions it was serving, then exits

To find one of these sessions again, open your [archived sessions](/docs/en/claude-code-on-the-web#find-an-archived-session) at claude.ai/code.

Remote Control doesn't reconnect on its own. To turn it back on after your organization allows it again, run `/remote-control` in the session or `claude remote-control` in your shell. Either command can fail with [`Remote Control is disabled by your organization's policy`](#remote-control-is-disabled-by-your-organizations-policy) until Claude Code on this machine has fetched the changed policy. An open session fetches it about once an hour.

### "Couldn't verify your organization's policy for remote control"

Claude Code couldn't fetch your organization's policy and has no saved copy on this machine to use instead, so it keeps Remote Control off until it can confirm that your organization allows it. This usually happens when you start Claude Code offline or before a VPN connects, or when a proxy interferes with the request. On a slow connection it can also appear while the first request is still in flight.

The message takes one of these forms:

* From `/remote-control` or `claude remote-control`: `Couldn't verify your organization's policy for remote control.` followed by what to do next
* From [auto-connect](#enable-remote-control-for-all-sessions) when a session starts: `couldn't verify your organization's policy — check your network connection and try again`, prefixed with `Remote Control failed` in the notification and `Remote Control disconnected` in the conversation. The session then leaves Remote Control off.

Restore your network connection first. Restart Claude Code if the message says to, then run `/remote-control` or `claude remote-control` again. If the message keeps appearing, run `claude doctor` and read its `Organization policy` line, which says why the policy didn't load.

Before v2.1.281, this state showed `Remote Control is disabled by your organization's policy` instead.

### "Remote credentials fetch failed"

Claude Code couldn't obtain a short-lived credential from the Anthropic API to establish the connection. To see the full error, start a session from your shell with a debug log, then search the log for `code-session`:

```bash theme={null}
claude --remote-control --debug-file claude-debug.log
```

Common causes:

* **Network or proxy issue**: a firewall or proxy may be blocking the outbound HTTPS request. Remote Control requires access to the Anthropic API on port 443.
* **Session creation failed**: if you also see `Session creation failed — see debug log`, the failure happened earlier in setup. Run the same search to find the error.
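
The log search and a basic reachability test can be sketched as follows, assuming `curl` is installed. The function names are hypothetical.

```bash theme={null}
# Hypothetical helper: show matching log lines with their line numbers.
search_debug_log() {
  grep -n 'code-session' "${1:-claude-debug.log}"
}

# Hypothetical helper: test outbound HTTPS to the API host on port 443.
check_api_reachable() {
  local code
  # curl reports 000 when it receives no HTTP response.
  code=$(curl -s -o /dev/null -w '%{http_code}' --max-time 10 \
    https://api.anthropic.com/ || true)
  if [ -z "$code" ] || [ "$code" = "000" ]; then
    echo "no HTTP response"
  else
    echo "got HTTP $code"
  fi
}
```

Any status code shows that something answered on port 443. A proxy that inspects TLS traffic can send that answer itself, so treat the result as a hint and rely on the debug log for the actual error.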

### "working folder not found"

In the terminal running [`claude remote-control`](#start-a-remote-control-session), `Session failed: working folder not found:` followed by a quoted path means a session couldn't start because no folder exists at that path.

* **The server is still running**: restore the folder and start the session again, or stop the server
* **The server has exited**: run `claude remote-control` again from a folder that exists
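
If you start the server from a script, you can check the folder first. This sketch, with a hypothetical function name, checks only at startup and can't catch a folder that's deleted while the server runs.

```bash theme={null}
# Hypothetical helper: start the server only from a folder that exists.
serve_from() {
  local dir="$1"
  if [ ! -d "$dir" ]; then
    echo "no such folder: $dir" >&2
    return 1
  fi
  # The subshell leaves your shell's current folder unchanged.
  (cd "$dir" && claude remote-control)
}
```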

Before v2.1.318, a session that failed this way showed `Session failed: spawn error:` and an `ENOENT` message that named a program file instead of the missing folder.

### "The program file this Remote Control started from is gone"

This warning in the terminal running [`claude remote-control`](#start-a-remote-control-session) means the program file the server started from is missing, and new sessions run the newer version that replaced it. To move the server to that version too, stop it and run `claude remote-control` again. If Claude Code is installed on network storage, restart the server now and follow [Install on network storage](/docs/en/setup#install-on-network-storage). Otherwise, new sessions keep starting even if you don't restart the server.

When the program file is gone and Claude Code finds no newer version to run, new sessions fail. The terminal shows an error such as `Session failed: program not found:`, or `Session failed: spawn error:` with `ENOENT`. Stop the server, [install Claude Code](/docs/en/setup#install-claude-code) again if `claude` doesn't run in your shell, and run `claude remote-control` again. Before v2.1.318, new sessions failed this way even with a newer version installed.

### "Couldn't reconnect to your Remote Control session"

When you resume a conversation with `claude --resume` or `claude --continue`, Claude Code reconnects to the Remote Control session recorded in that conversation. This message means the reconnection failed for a reason that may be temporary, such as a network interruption or a server error, so Claude Code can't confirm whether the remote session still exists.

The full message looks like this:

```text theme={null}
Couldn't reconnect to your Remote Control session. Retry, or start a fresh session without --resume.
```

Run `/remote-control` to retry the connection. Your local session keeps running without Remote Control in the meantime. To create a new Remote Control session instead, start Claude Code with `claude --remote-control`.

If the server reports that the previous session is gone, you don't see this message. Claude Code starts a new session in its place or shows [`Previous session is unavailable — run /remote-control to start a new one`](#previous-session-is-unavailable).

### "Previous session is unavailable — run /remote-control to start a new one"

Claude Code couldn't restore the previous Remote Control session and stopped instead of starting a new one on its own. This message can appear after you resume a conversation with `claude --resume` or `claude --continue`, or after Claude Code [reconnects on its own following a disconnect](/docs/en/errors#remote-control-couldnt-refresh-your-login).

Run `/remote-control` to start a new Remote Control session under the current login; your local session keeps running without Remote Control in the meantime. The related message `Remote Control could not verify the signed-in account — run /remote-control to reconnect` has the same fix. If you run `/remote-control` after `Previous session is unavailable` without restarting Claude Code first, Claude Code leaves the conversation's earlier messages out of the new session.

### "Remote Control got an unexpected server response"

While Claude Code was creating the remote session or fetching its credentials, the Remote Control server accepted a request but replied in a form this version of Claude Code couldn't read. Exit Claude Code, run `claude update`, and resume the conversation with `claude --continue`. Then run `/remote-control` to reconnect.
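
The shell steps above can be run one after the other from a single function. This is a minimal sketch. `update_and_resume` is a hypothetical helper name.

```bash theme={null}
# update_and_resume is a hypothetical helper, not part of Claude Code.
update_and_resume() {
  claude update
  claude --continue
}
```

Run `update_and_resume` from the project folder the conversation belongs to. `/remote-control` is typed at the Claude Code prompt, so it stays a manual step.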

### "Trusted devices now required — run /remote-control to start a new session"

This message means your Remote Control session started without the [Trusted Devices](#trusted-devices) requirement, and the requirement now applies to you. Your local session keeps running without Remote Control.

If you set `DISABLE_TELEMETRY` or `DO_NOT_TRACK`, check the [Remote Control requirement for these variables](#requirements) before you start a new session. At the Claude Code prompt in your terminal, run `/remote-control` to start a new Remote Control session. Then [open the new session](#connect-from-another-device) from your phone or browser. The new session has a different URL, and your phone or browser might not show the conversation's earlier messages.
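
If you aren't sure whether either variable is set, you can list the ones your shell exports. This is a minimal sketch that assumes the variables come from your shell environment. `list_tracking_vars` is a hypothetical helper name.

```bash theme={null}
# list_tracking_vars is a hypothetical helper, not part of Claude Code.
# Assumption: the variables are set in the shell environment.
list_tracking_vars() {
  for name in DISABLE_TELEMETRY DO_NOT_TRACK; do
    # printenv fails when the variable isn't exported, so unset names are skipped.
    if value=$(printenv "$name"); then
      echo "$name=$value"
    fi
  done
}
```

No output from `list_tracking_vars` means this shell exports neither variable. It doesn't show values set elsewhere, such as in a Claude Code settings file.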

### "Your organization requires Trusted Devices for Remote Control, but this device is not enrolled"

Your organization has [Trusted Devices](#trusted-devices) enabled and this machine has not enrolled yet. Run `/login` in Claude Code. Enrollment happens as part of sign-in.

### "session expired for trusted-device check"

Your sign-in is more than 18 hours old. Run `/login` in Claude Code, or confirm with Face ID, Touch ID, Windows Hello, or a passkey when claude.ai or the mobile app prompts you. See [Trusted Devices](#trusted-devices).

## Related resources

* [Use Claude Code in the cloud](/docs/en/claude-code-on-the-web): run sessions in the cloud instead of on your machine, configured through [cloud environments](/docs/en/cloud-environments)
* [Cross-session messaging](/docs/en/cross-session-messaging): let Claude message your sessions on other machines or your [cloud sessions](/docs/en/claude-code-on-the-web)
* [Channels](/docs/en/channels): forward Telegram, Discord, or iMessage into a session so Claude reacts to messages while you're away
* [Authentication](/docs/en/authentication): set up `/login` and manage credentials for claude.ai
* [CLI reference](/docs/en/cli-reference): full list of flags and commands, including `claude remote-control`
* [Security](/docs/en/security): how Remote Control sessions fit into the Claude Code security model
* [Data usage](/docs/en/data-usage): what data flows through the Anthropic API during local, Remote Control, and cloud sessions