# Run prompts on a schedule
Source: https://code.claude.com/docs/en/scheduled-tasks

Use `/loop` and the cron scheduling tools to run prompts repeatedly, poll for status, or set one-time reminders within a Claude Code session.

Session-scoped scheduled tasks let Claude re-run a prompt automatically on an interval while the session is open. Use them to poll a deployment, babysit a PR, check back on a long-running build, or remind yourself to do something later in the session.

> [!NOTE]
>
> These cases are covered on other pages:
>
> * **Reacting to events as they happen instead of polling**: see [Channels](/docs/en/channels). Your CI can push the failure into the session directly.
> * **Keeping the session working turn after turn toward a condition rather than on an interval**: see [`/goal`](/docs/en/goal).

Tasks are session-scoped. When you resume with `--resume` or `--continue`, Claude Code restores tasks that haven't [expired](#recurring-task-expiry), except those listed under [Limitations](#limitations). For scheduling that survives independently of any session, create a [cloud scheduled task](/docs/en/routines), set up a [Desktop scheduled task](/docs/en/desktop-scheduled-tasks), or use [GitHub Actions](/docs/en/github-actions).

## Compare scheduling options

Claude Code offers three ways to schedule recurring or one-off work:

| | [Cloud](/docs/en/routines) | [Desktop](/docs/en/desktop-scheduled-tasks) | [`/loop`](/docs/en/scheduled-tasks) |
| :- | :- | :- | :- |
| Runs on | Cloud, Anthropic-managed by default | Your machine | Your machine |
| Requires machine on | No | Yes | Yes |
| Requires open session | No | No | Yes |
| Persistent across restarts | Yes | Yes | Restored on `--resume`, with [exceptions](/docs/en/scheduled-tasks#limitations) |
| Access to local files | No (fresh clone) | Yes | Yes |
| MCP servers | Connectors configured per task | [Config files](/docs/en/mcp) and connectors | Inherits from session |
| Permission prompts | [Auto mode](/docs/en/routines#permission-prompts-during-a-run) by default | Configurable per task | Inherits from session |
| Customizable schedule | Yes | Yes | Yes |
| Minimum interval | 1 hour | 1 minute when Claude sets it, [1 hour in the forms](/docs/en/desktop-scheduled-tasks#schedule-options) | 1 minute |

> [!TIP]
>
> Use **cloud tasks** for work that should run reliably without your machine. Use **Desktop tasks** when you need access to local files and tools. Use **`/loop`** for quick polling during a session.

## Run a prompt repeatedly with /loop

The `/loop` [bundled skill](/docs/en/commands) is the quickest way to run a prompt on repeat while the session stays open. Both the interval and the prompt are optional, and what you provide determines how the loop behaves.

| What you provide | Example | What happens |
| :- | :- | :- |
| Interval and prompt | `/loop 5m check the deploy` | Your prompt runs on a [fixed schedule](#run-on-a-fixed-interval) |
| Prompt only | `/loop check the deploy` | Your prompt runs at an [interval Claude chooses](#let-claude-choose-the-interval) each iteration |
| Interval only, or nothing | `/loop` | The [built-in maintenance prompt](#run-the-built-in-maintenance-prompt) runs, or your `loop.md` if one exists |

You can also pass a skill as the prompt, for example `/loop 20m /review-pr 1234`, to re-run that skill each iteration. A scheduled run executes only skills that Claude is [allowed to invoke on its own](/docs/en/skills#control-who-invokes-a-skill). The following reach Claude as plain text instead of executing:

* Built-in commands such as `/permissions`, `/model`, or `/clear`
* Skills marked [`disable-model-invocation: true`](/docs/en/skills#frontmatter-reference), including the bundled `/verify` skill
* Skills withheld from Claude by a [`skillOverrides`](/docs/en/skills#override-skill-visibility-from-settings) setting or a `Skill` [deny rule](/docs/en/skills#restrict-claude’s-skill-access)
* [MCP prompts](/docs/en/mcp#use-mcp-prompts-as-commands) such as `/mcp__github__list_prs`

### Run on a fixed interval

When you supply an interval, Claude converts it to a cron expression, schedules the job, and confirms the cadence and job ID.

```text theme={null}
/loop 5m check if the deployment finished and tell me what happened
```

The interval can lead the prompt as a bare token like `30m`, or trail it as a clause like `every 2 hours`. Supported units are `s` for seconds, `m` for minutes, `h` for hours, and `d` for days.
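As a rough model of the two positions, the sketch below splits the text after `/loop` into an interval and a prompt. The function name `split_loop_args` and both regular expressions are hypothetical.

```python
import re
from typing import Optional, Tuple

UNIT_SECONDS = {"s": 1, "m": 60, "h": 3600, "d": 86400}

# Patterns: a leading token like "30m", or a trailing "every 2 hours".
LEADING = re.compile(r"^(\d+)([smhd])(?:\s+(.*))?$", re.DOTALL)
TRAILING = re.compile(
    r"^(.*?)\s*\bevery\s+(\d+)\s*(second|minute|hour|day)s?$",
    re.DOTALL | re.IGNORECASE,
)


def split_loop_args(args: str) -> Tuple[Optional[int], str]:
    """Hypothetical helper: return (interval in seconds or None, prompt)."""
    args = args.strip()
    match = LEADING.match(args)
    if match:
        return int(match[1]) * UNIT_SECONDS[match[2]], match[3] or ""
    match = TRAILING.match(args)
    if match:
        # The first letter of each unit word is its short form: s, m, h, d.
        unit = match[3][0].lower()
        return int(match[2]) * UNIT_SECONDS[unit], match[1]
    # No interval found: the whole text is the prompt.
    return None, args


print(split_loop_args("5m check the deploy"))             # (300, 'check the deploy')
print(split_loop_args("check the deploy every 2 hours"))  # (7200, 'check the deploy')
print(split_loop_args("check the deploy"))                # (None, 'check the deploy')
```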

Seconds are rounded up to the nearest minute because cron has one-minute granularity. Intervals that don't map to a clean cron step, such as `7m` or `90m`, are rounded to the nearest interval that does, and Claude tells you which one it picked.

### Let Claude choose the interval

When you omit the interval, Claude chooses one dynamically instead of running on a fixed cron schedule. After each iteration it picks a delay between one minute and one hour based on what it observed: short waits while a build is finishing or a PR is active, longer waits when nothing is pending. The chosen delay and the reason for it are printed at the end of each iteration.

The example below checks CI and review comments, with Claude waiting longer between iterations once the PR goes quiet:

```text theme={null}
/loop check whether CI passed and address any review comments
```

In a session where the [Monitor tool is available](/docs/en/tools-reference#monitor-tool), Claude may use it directly when you ask for a dynamic `/loop` schedule. Monitor runs a background script and streams each output line back, which avoids polling altogether and is often more token-efficient and responsive than re-running a prompt on an interval.

A dynamically scheduled loop appears in your [scheduled task list](#manage-scheduled-tasks), so you can ask Claude to list or cancel it. The loop [expires 30 days after it starts](#recurring-task-expiry).

> [!NOTE]
>
> Dynamically chosen intervals and the [built-in maintenance prompt](#run-the-built-in-maintenance-prompt) work on every provider, and with [feature-flag fetching](/docs/en/env-vars#features-that-need-feature-flag-fetching) turned off. On Amazon Bedrock, Claude Platform on AWS, Google Cloud's Agent Platform, and Microsoft Foundry, or with fetching turned off, both require Claude Code v2.1.248 or later.

### Run the built-in maintenance prompt

When you omit the prompt, Claude uses a built-in maintenance prompt. On each iteration it works through the following, in order:

* continue any unfinished work from the conversation
* tend to the current branch's pull request: review comments, failed CI runs, merge conflicts
* run cleanup passes such as bug hunts or simplification when nothing else is pending

Each run goes through your session's [permission checks](/docs/en/permissions) before it pushes or deletes anything.

A bare `/loop` runs this prompt at a [dynamically chosen interval](#let-claude-choose-the-interval):

```text theme={null}
/loop
```

Add an interval, for example `/loop 15m`, to run it on a fixed schedule instead. To replace the built-in prompt with your own default, see [Customize the default prompt with loop.md](#customize-the-default-prompt-with-loop-md).

### Customize the default prompt with loop.md

Create a `loop.md` file to replace the [built-in maintenance prompt](#run-the-built-in-maintenance-prompt) with your own instructions. It defines a single default prompt for bare `/loop`, not a list of separate scheduled tasks, and Claude Code ignores it whenever you supply a prompt on the command line. To schedule additional prompts alongside it, use `/loop <prompt>` or [ask Claude directly](#manage-scheduled-tasks).

Claude looks for the file in two locations and uses the first one it finds.

| Path | Scope |
| :- | :- |
| `.claude/loop.md` | Project-level. Takes precedence when both files exist. |
| `~/.claude/loop.md` | User-level. Applies in any project that does not define its own. |

Write the `loop.md` file in plain Markdown, as in this example that keeps a release branch healthy:

```markdown title=".claude/loop.md" theme={null}
Check the `release/next` PR. If CI is red, pull the failing job log,
diagnose, and push a minimal fix. If new review comments have arrived,
address each one and resolve the thread. If everything is green and
quiet, say so in one line.
```

Edits to `loop.md` take effect on the next iteration, so you can refine the instructions while a loop is running. When no `loop.md` exists in either location, the loop falls back to the built-in maintenance prompt. Keep the file concise: content beyond 25,000 bytes is truncated.
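The lookup order and size limit can be sketched as follows. The `load_default_prompt` name is hypothetical.

```python
from pathlib import Path
from typing import Optional

MAX_BYTES = 25_000


def load_default_prompt(project: Path, home: Path) -> Optional[str]:
    """Hypothetical lookup; None means use the built-in maintenance prompt."""
    candidates = (
        project / ".claude" / "loop.md",  # project-level, checked first
        home / ".claude" / "loop.md",     # user-level fallback
    )
    for path in candidates:
        if path.is_file():
            data = path.read_bytes()[:MAX_BYTES]
            return data.decode("utf-8", errors="ignore")
    return None


prompt = load_default_prompt(Path.cwd(), Path.home())
print("built-in prompt" if prompt is None else prompt)
```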

### Stop a loop

* **[Self-paced loop](#let-claude-choose-the-interval)**: while the loop is waiting for its next iteration, press `Esc` on an empty prompt to stop it. You can also stop it with `Ctrl+C` while Claude is idle, except in a [background session you've attached to](#detach-without-stopping-a-loop). When you stop it, you see a `Pending wakeup cancelled` notice.
* **[Fixed-interval loop](#run-on-a-fixed-interval)**: to stop a loop such as `/loop 5m`, ask Claude to cancel it, for example `cancel the deploy check loop`. `Esc` and `Ctrl+C` don't stop it, or any task you [scheduled by asking Claude directly](#manage-scheduled-tasks). A loop you don't cancel ends [30 days after you start it](#recurring-task-expiry).

In [self-paced mode](#let-claude-choose-the-interval), Claude can also end the loop on its own once the task is complete. Claude calls the [`ScheduleWakeup` tool](/docs/en/tools-reference) with `stop: true`, which cancels the pending wakeup immediately.

A self-paced loop can also stop when an iteration ends without Claude scheduling the next one. To get one extra iteration about 20 minutes later in that case, see [`CLAUDE_CODE_LOOP_KEEPALIVE`](/docs/en/env-vars#variables).

#### Detach without stopping a loop

When you're [attached to a background session](/docs/en/agent-view#attach-to-a-session) and Claude is idle, press `Ctrl+C` twice on an empty prompt to detach. A self-paced loop waiting there for its next iteration keeps running, and that iteration starts on schedule. To stop the loop instead, press `Esc` before you detach. Detaching with `Ctrl+C` without stopping the loop requires Claude Code v2.1.295 or later.

## Set a one-time reminder

For one-shot reminders, describe what you want in natural language instead of using `/loop`. Claude schedules a single-fire task that deletes itself after running.

```text theme={null}
remind me at 3pm to push the release branch
```

```text theme={null}
in 45 minutes, check whether the integration tests passed
```

Claude pins the fire time to a specific minute and hour using a cron expression and confirms when it will fire.

## Manage session-scoped scheduled tasks

Ask Claude in natural language to list or cancel tasks, or reference the underlying tools directly.

```text theme={null}
what scheduled tasks do I have?
```

```text theme={null}
cancel the deploy check job
```

These are the underlying tools Claude uses:

| Tool | Purpose |
| :- | :- |
| `CronCreate` | Schedule a new task. Accepts a 5-field cron expression, the prompt to run, and whether it recurs or fires once. |
| `CronList` | List scheduled tasks with their IDs, schedules, [next run times](#jitter), and prompts. |
| `CronDelete` | Cancel a task by ID. |

Each scheduled task has an 8-character ID you can pass to `CronDelete`. A session can hold up to 50 scheduled tasks at once.

## How session-scoped scheduled tasks run

The scheduler checks every second for due tasks and enqueues them at low priority. A scheduled prompt fires between your turns, not while Claude is mid-response. If Claude is busy when a task comes due, the prompt waits until the current turn ends.
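A simplified simulation of this behavior, including the [no catch-up rule](#limitations) for runs missed while Claude is busy. The `Task` and `Scheduler` classes are hypothetical, time is a plain count of seconds, and jitter is left out.

```python
from dataclasses import dataclass
from typing import List


@dataclass(eq=False)  # compare tasks by identity
class Task:
    prompt: str
    interval: int  # seconds between runs
    next_due: int  # second at which the task is next due


class Scheduler:
    """Hypothetical model: enqueue due tasks, deliver them only when idle."""

    def __init__(self, tasks: List[Task]):
        self.tasks = tasks
        self.queue: List[Task] = []

    def tick(self, now: int, busy: bool) -> List[str]:
        for task in self.tasks:
            if now >= task.next_due:
                # Queue each task at most once, however many runs pass.
                if task not in self.queue:
                    self.queue.append(task)
                task.next_due = now + task.interval
        if busy:
            return []  # mid-response: the queued prompts wait
        fired, self.queue = self.queue, []
        return [task.prompt for task in fired]


scheduler = Scheduler([Task("check deploy", interval=60, next_due=60)])
log = []
for second in range(251):  # one tick per second
    busy = 50 <= second < 200  # a long turn spans three due times
    for prompt in scheduler.tick(second, busy):
        log.append((second, prompt))

print(log)  # [(200, 'check deploy'), (240, 'check deploy')]
```

The runs due at seconds 60, 120, and 180 collapse into a single fire when the turn ends at second 200.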

Tasks run in the time zone of the machine or container that runs Claude Code, so the cron expression `0 9 * * *` means 9am in that zone.
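This matters when the container's zone differs from yours. The sketch below assumes a container set to UTC and a user at a fixed UTC-5 offset. The date, the offset, and the `next_nine_am` helper are illustrative.

```python
from datetime import datetime, timedelta, timezone


def next_nine_am(now: datetime) -> datetime:
    """Hypothetical helper: next match for `0 9 * * *` in now's time zone."""
    candidate = now.replace(hour=9, minute=0, second=0, microsecond=0)
    return candidate if candidate > now else candidate + timedelta(days=1)


container_now = datetime(2025, 1, 6, 12, 0, tzinfo=timezone.utc)  # assumed UTC
user_zone = timezone(timedelta(hours=-5))  # assumed fixed offset

fire = next_nine_am(container_now)
print(fire.strftime("%H:%M"))                        # 09:00
print(fire.astimezone(user_zone).strftime("%H:%M"))  # 04:00
```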

### Jitter

A scheduled task can run at a different time than its schedule says. To keep many sessions from calling the API at the same moment, Claude Code can [start a recurring task late](#how-late-a-recurring-task-runs) or [a one-shot task early](#when-a-one-shot-task-runs-early).

To see when a task is next due, read the row under Claude's `CronCreate` call in your terminal. The row shows that time after the schedule, for example `next run 10:21 AM`. To check again later, [ask Claude to list your tasks](#manage-scheduled-tasks) and look for `next run` in the rows under the `CronList` call. Next run times in these rows require Claude Code v2.1.299 or later.

#### How late a recurring task runs

Unless it runs every five minutes, a recurring task starts each run late by up to half the gap to the next run, capped at 30 minutes. Your task falls into one of three cases:

* **Evenly spaced runs**: a task with equal gaps, such as hourly, daily, or every 10 minutes, runs the same number of minutes late every time, including when the session is idle.
* **Unevenly spaced runs**: a task with uneven gaps, such as one scheduled for `:00` and `:15` each hour, can start a different number of minutes late at each scheduled time.
* **Every five minutes**: a task written `*/5 * * * *` isn't delayed. A run exactly five minutes after the last one would start after a five-minute [prompt cache](/docs/en/prompt-caching#which-ttl-each-request-gets) had expired, so each run starts 15 seconds sooner.

The following table shows when each run starts for common schedules.

| Schedule | When each run starts |
| :- | :- |
| Every 5 minutes, written `*/5 * * * *`, which is what `/loop 5m` creates | 4 minutes 45 seconds after the previous run |
| Every 10 minutes | 0 to 5 minutes late |
| Every 30 minutes | 0 to 15 minutes late |
| Every hour, or less often such as daily | 0 to 30 minutes late |

For example, `7,37 * * * *` schedules a task for 7 and 37 minutes past the hour, which are 30 minutes apart, so its delay is somewhere between 0 and 15 minutes. If this task's delay is 6 minutes, it runs at 13 and 43 minutes past every hour. Changing the schedule to a different minute moves the run time, and a delay is still added on top.
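The upper bound on the delay can be computed for any task that repeats each hour. This sketch covers only the bound, not how Claude Code picks the actual delay within it, and it skips the `*/5 * * * *` special case. Both function names are hypothetical.

```python
from typing import Dict, List


def max_delays(minutes: List[int]) -> Dict[int, float]:
    """Map each scheduled minute to its largest possible delay, in minutes."""
    minutes = sorted(minutes)
    caps = {}
    for i, minute in enumerate(minutes):
        following = minutes[(i + 1) % len(minutes)]
        # Wrap past the hour; a single entry means a 60-minute gap.
        gap = (following - minute) % 60 or 60
        caps[minute] = min(gap / 2, 30.0)  # half the gap, at most 30 minutes
    return caps


def delayed_minutes(minutes: List[int], delay: int) -> List[int]:
    """Minutes past the hour at which runs start for a given delay."""
    return [(minute + delay) % 60 for minute in minutes]


print(max_delays([7, 37]))          # {7: 15.0, 37: 15.0}
print(max_delays([0, 15]))          # {0: 7.5, 15: 22.5}
print(delayed_minutes([7, 37], 6))  # [13, 43]
```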

#### When a one-shot task runs early

A one-shot task scheduled for `:00` or `:30` can run up to 90 seconds early. When the timing matters, schedule it for any other minute, such as `3 9 * * *`.
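A small sketch of the earliest start this rule allows. The `earliest_start` helper and the date are illustrative.

```python
from datetime import datetime, timedelta


def earliest_start(scheduled: datetime) -> datetime:
    """Hypothetical helper: lower bound on when a one-shot task can run."""
    if scheduled.minute in (0, 30):
        return scheduled - timedelta(seconds=90)
    return scheduled  # other minutes aren't moved earlier


print(earliest_start(datetime(2025, 1, 6, 9, 0)).time())  # 08:58:30
print(earliest_start(datetime(2025, 1, 6, 9, 3)).time())  # 09:03:00
```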

### When a recurring task expires

A recurring task expires 30 days after you create it. If your session is still running, the task runs one last time, then deletes itself. To keep the task going, [cancel](#manage-scheduled-tasks) and recreate it before it expires, or use [cloud scheduled tasks](/docs/en/routines) or [Desktop scheduled tasks](/docs/en/desktop-scheduled-tasks) instead.

Before v2.1.330, recurring tasks expired after 7 days. Fixed-interval loops and other recurring tasks created on those versions keep that limit.
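To estimate when a task will expire, use the version that created it, not the version you run now. A minimal sketch, where the `expires_at` helper, the dates, and the older version number are illustrative:

```python
from datetime import datetime, timedelta


def expires_at(created: datetime, created_on_version: str) -> datetime:
    """Hypothetical helper: expiry depends on the version that made the task."""
    version = tuple(int(part) for part in created_on_version.split("."))
    days = 30 if version >= (2, 1, 330) else 7
    return created + timedelta(days=days)


created = datetime(2025, 3, 1, 9, 0)
print(expires_at(created, "2.1.330"))  # 2025-03-31 09:00:00
print(expires_at(created, "2.1.299"))  # 2025-03-08 09:00:00
```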

## Cron expression reference

`CronCreate` accepts standard 5-field cron expressions: `minute hour day-of-month month day-of-week`. All fields support wildcards (`*`), single values (`5`), steps (`*/15`), ranges (`1-5`), and comma-separated lists (`1,15,30`).

| Example | Meaning |
| :- | :- |
| `*/5 * * * *` | Every 5 minutes |
| `0 * * * *` | Every hour on the hour |
| `7 * * * *` | Every hour at 7 minutes past |
| `0 9 * * *` | Every day at 9am local |
| `0 9 * * 1-5` | Weekdays at 9am local |
| `30 14 15 3 *` | March 15 at 2:30pm local |

Day-of-week runs from `0` for Sunday through `6` for Saturday, and `7` also means Sunday. Extended syntax such as `L`, `W`, and `?` and name aliases such as `MON` or `JAN` are not supported.

When both day-of-month and day-of-week are constrained, a date matches if either field matches. This follows standard vixie-cron semantics.
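A minimal matcher for these rules, useful for checking an expression before you schedule it. It is a sketch, not Claude Code's parser: the function names are hypothetical and input isn't validated.

```python
from datetime import datetime
from typing import Set


def parse_field(field: str, low: int, high: int) -> Set[int]:
    """Expand wildcards, values, ranges, steps, and lists into a set."""
    values = set()
    for part in field.split(","):
        base, _, step = part.partition("/")
        if base == "*":
            start, end = low, high
        elif "-" in base:
            start, end = map(int, base.split("-"))
        else:
            start = end = int(base)
        values.update(range(start, end + 1, int(step or 1)))
    return values


def matches(expr: str, when: datetime) -> bool:
    minute, hour, dom, month, dow = expr.split()
    if (when.minute not in parse_field(minute, 0, 59)
            or when.hour not in parse_field(hour, 0, 23)
            or when.month not in parse_field(month, 1, 12)):
        return False
    dom_ok = when.day in parse_field(dom, 1, 31)
    # Fold 7 onto 0 so both mean Sunday; isoweekday() gives Sunday as 7.
    dow_ok = when.isoweekday() % 7 in {d % 7 for d in parse_field(dow, 0, 7)}
    # A wildcard "*" leaves a day field unconstrained.
    if dom == "*" or dow == "*":
        return dom_ok and dow_ok
    return dom_ok or dow_ok  # both constrained: either field may match


# "0 9 15 * 1" matches 9am on the 15th and 9am on every Monday.
print(matches("0 9 15 * 1", datetime(2025, 1, 6, 9, 0)))   # True (Monday)
print(matches("0 9 15 * 1", datetime(2025, 1, 15, 9, 0)))  # True (the 15th)
print(matches("0 9 15 * 1", datetime(2025, 1, 14, 9, 0)))  # False
```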

## Disable session-scoped scheduled tasks

Set `CLAUDE_CODE_DISABLE_CRON=1` in your environment to disable the scheduler entirely. `CronCreate` and `/loop` become unavailable, and any already-scheduled tasks stop firing. While the project's `.claude/scheduled_tasks.json` file holds tasks, `CronList` and `CronDelete` stay available, so you can still ask Claude to list or cancel them. See [Environment variables](/docs/en/env-vars) for the full list of disable flags.

## Limitations

Session-scoped scheduling has inherent constraints:

* Tasks fire only while Claude Code is running and idle. Closing the terminal or letting the session exit stops them from firing. [Backgrounding the session](/docs/en/agent-view#from-inside-a-session) carries `/loop` tasks over to a background session, which keeps running without a terminal.
* Missed runs don't catch up. If a task's scheduled time passes while Claude is busy on a long-running request, the task fires once when Claude becomes idle, not once per missed interval.
* In a [background session](/docs/en/agent-view#from-inside-a-session), a [self-paced loop](#let-claude-choose-the-interval) stops if its next wakeup comes due while the session's process isn't running, such as after a crash. When the process starts again, the transcript shows a [notice that the wakeup won't fire](/docs/en/errors#restarted-after-its-next-loop-wakeup-was-due). To continue the loop, [reply to the session](/docs/en/agent-view#peek-and-reply) and ask Claude to keep it running.
* When you resume with `claude --resume` or `claude --continue`, Claude Code restores tasks scheduled with `CronCreate`, except [expired](#seven-day-expiry) recurring tasks and one-shot tasks whose time has passed. You also lose session-scoped tasks if you exit between turns by choosing `Exit and stop tasks`. After you resume, rerun your earlier `/loop` command to restart a [self-paced loop](#let-claude-choose-the-interval) or another loop you lost.
* A restored recurring task doesn't fire for the runs it missed while the session wasn't running. Its next run is the first one due after you resume, and [jitter](#jitter) applies to that run.
* When you resume with `claude --resume` or `claude --continue`, Claude Code doesn't restart the background Bash commands and monitors that were running when the session ended. If you still need one, ask Claude to start it again.
* With [feature-flag fetching off](/docs/en/env-vars#features-that-need-feature-flag-fetching), Claude Code stores a task you asked to keep across sessions in the project's `.claude/scheduled_tasks.json` file. When the `.claude` directory or that file is a symlink, Claude Code returns an error. To run a saved task in another folder, such as a new worktree, create it again in that folder.
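The resume rule for `CronCreate` tasks can be sketched as a filter. The `SavedTask` fields and the `restore` function are hypothetical, the 30-day limit assumes tasks created on v2.1.330 or later, and self-paced loops and `Exit and stop tasks` are left out.

```python
from dataclasses import dataclass
from datetime import datetime, timedelta
from typing import List, Optional

EXPIRY = timedelta(days=30)  # assumes tasks created on v2.1.330 or later


@dataclass
class SavedTask:  # hypothetical shape, not the stored format
    prompt: str
    recurring: bool
    created: datetime
    fire_at: Optional[datetime] = None  # set for one-shot tasks only


def restore(tasks: List[SavedTask], now: datetime) -> List[str]:
    """Return the prompts of tasks that would come back on resume."""
    kept = []
    for task in tasks:
        if task.recurring:
            alive = now < task.created + EXPIRY  # drop expired recurring tasks
        else:
            alive = task.fire_at is not None and task.fire_at > now  # drop past one-shots
        if alive:
            kept.append(task.prompt)
    return kept


now = datetime(2025, 3, 20, 12, 0)
saved = [
    SavedTask("check deploy", True, datetime(2025, 3, 10)),
    SavedTask("old poll", True, datetime(2025, 2, 1)),
    SavedTask("missed reminder", False, datetime(2025, 3, 20), datetime(2025, 3, 20, 9, 0)),
    SavedTask("push release", False, datetime(2025, 3, 20), datetime(2025, 3, 20, 15, 0)),
]
print(restore(saved, now))  # ['check deploy', 'push release']
```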

For cron-driven automation that needs to run unattended:

* [Cloud scheduled tasks](/docs/en/routines): run in the cloud on a schedule, via API call, or on GitHub events
* [GitHub Actions](/docs/en/github-actions#run-on-a-schedule): use a `schedule` trigger in CI
* [Desktop scheduled tasks](/docs/en/desktop-scheduled-tasks): run locally on your machine