# Catch security issues as Claude writes code
Source: https://code.claude.com/docs/en/security-guidance

Install the security-guidance plugin to have Claude review its own code changes for vulnerabilities and fix them in the same session.

The security-guidance plugin has Claude check its own code changes for common vulnerabilities as it works and fix what it finds in the same session. It catches issues such as injection, unsafe deserialization, and unsafe DOM APIs before the code reaches a pull request, so less security review falls to human reviewers downstream. Once installed, the plugin runs automatically.

The plugin is the in-session companion to [Code Review](/docs/en/code-review), which runs on pull requests. This plugin reduces the issues that reach the PR, and Code Review catches the ones that still get through. For how the plugin layers with on-demand review and CI scanning, or to scan code you already have rather than changes Claude is writing, see [How this fits with other security tools](#how-this-fits-with-other-security-tools).

## Prerequisites

* Python 3.7 or later on your `PATH`. The agentic commit review needs Python 3.10 or later, as do all model-backed reviews when Claude Code uses a third-party provider such as Amazon Bedrock or Google Cloud's Agent Platform. The plugin prefers the versioned interpreters `python3.13` through `python3.10`, then falls back to `python3`, `python`, and `py -3`
* A git repository for the directory you work in. The end-of-turn and commit reviews diff against git state and skip silently outside a repository. The per-edit pattern check works anywhere

On first run, the plugin creates a virtual environment under `~/.claude/security/` and installs the Claude Agent SDK into it, which requires `pip` and network access. If that install fails, or the available Python is older than 3.10, the result depends on how you authenticate. With first-party authentication, the commit review falls back to a single-shot review instead of the agentic one. With a third-party provider such as Amazon Bedrock or Google Cloud's Agent Platform, all model-backed reviews depend on the SDK, so they skip. The plugin shows a one-time notice when an older Python is the cause.
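
The interpreter preference and the commit review fallback can be sketched as two small functions. This is a minimal model of the rules on this page, not the plugin's source: the function names and the mode strings are hypothetical.

```python
import shutil

# Preference order described in the prerequisites.
CANDIDATES = [
    ["python3.13"], ["python3.12"], ["python3.11"], ["python3.10"],
    ["python3"], ["python"], ["py", "-3"],
]


def pick_interpreter(which=shutil.which):
    """Hypothetical helper: return the first candidate found on PATH, or None."""
    for command in CANDIDATES:
        if which(command[0]):
            return command
    return None


def commit_review_mode(version, sdk_installed, third_party):
    """Hypothetical helper: name the kind of commit review you can expect."""
    if version >= (3, 10) and sdk_installed:
        return "agentic"
    # Without a usable SDK, third-party providers have no fallback.
    return "skipped" if third_party else "single-shot"
```

For example, `commit_review_mode((3, 9), True, False)` returns `"single-shot"`, while the same Python on a third-party provider returns `"skipped"`.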

## Install the plugin

To install the plugin from the [official Anthropic marketplace](/docs/en/plugins/anthropic-marketplaces), run `claude` in your terminal, then paste this command at the Claude Code prompt:

```text theme={null}
/plugin install security-guidance@claude-plugins-official
```

In the panel that opens, select **Install for you (user scope)** so the plugin loads in every new local session you start on this machine. The install is done when you see `Plugin is now active.` To fix an install error, search for its message in [Troubleshoot plugins](/docs/en/plugins/troubleshooting).

Installing works differently in the desktop app, the VS Code extension, and cloud sessions:

* **Claude desktop app, local session**: use the **Desktop app** tab under [Install a plugin](/docs/en/plugins/install#install-a-plugin)
* **Claude desktop app, SSH session**: [install the plugin on the remote machine](/docs/en/desktop-ssh-troubleshooting#install-a-plugin-on-the-remote-machine), where the [prerequisites](#prerequisites) apply. A copy on your computer isn't always enough: the plugin's reviews are hooks, and Desktop [doesn't always send a plugin's hooks](/docs/en/desktop-ssh-troubleshooting#plugin-hooks-that-dont-run-in-an-ssh-session) to the remote machine. After the install, start a new session. To check that the plugin's reviews run there, see [Troubleshooting](#troubleshooting); the log file named in that section is on the remote machine
* **VS Code extension**: install from the [**Manage plugins** dialog](/docs/en/vs-code-guide#manage-plugins)
* **Cloud sessions**: a cloud session doesn't load plugins from your user settings, as [What carries over from your setup](/docs/en/cloud-environments#what-carries-over-from-your-setup) explains. For plugins your organization distributes through managed settings, see [Manage plugins for your organization](/docs/en/plugins/org)

### Enable for your team in local sessions

To turn the plugin on in the local sessions your teammates start in the repository, declare it in the project's checked-in settings:

```json .claude/settings.json theme={null}
{
  "enabledPlugins": {
    "security-guidance@claude-plugins-official": true
  }
}
```

Each teammate also [runs `claude plugin install security-guidance@claude-plugins-official --scope project`](/docs/en/plugins/loading#enabled-in-project-settings-but-not-installed) once per clone.
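
If the repository already has a `.claude/settings.json`, merge the entry in rather than overwriting the file. The following is a minimal sketch, assuming the existing file is plain JSON with a top-level object; `enable_plugin` is a hypothetical helper, not part of the plugin.

```python
import json
from pathlib import Path

PLUGIN = "security-guidance@claude-plugins-official"


def enable_plugin(repo_root):
    """Hypothetical helper: enable the plugin and keep existing settings."""
    path = Path(repo_root) / ".claude" / "settings.json"
    # Assumption: the file, if present, is plain JSON with a top-level object.
    settings = json.loads(path.read_text(encoding="utf-8")) if path.exists() else {}
    # setdefault preserves any other plugins the project already lists.
    settings.setdefault("enabledPlugins", {})[PLUGIN] = True
    path.parent.mkdir(parents=True, exist_ok=True)
    path.write_text(json.dumps(settings, indent=2) + "\n", encoding="utf-8")
    return settings
```

Call `enable_plugin(".")` from the repository root, then commit the updated file.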

Administrators can enable the plugin organization-wide by setting [`enabledPlugins`](/docs/en/settings-reference#enabledplugins) in [managed settings](/docs/en/admin-setup).

## What the plugin checks

The plugin reviews Claude's work at three points, each at a different depth:

* [On each file edit](#on-each-file-edit): a fast pattern match for risky calls, with no model call
* [At the end of each turn](#at-the-end-of-each-turn): a background model review of everything that turn changed
* [On each commit or push Claude makes](#on-each-commit-or-push-claude-makes): a deeper agentic review that reads surrounding code

You can extend each layer by [adding your own rules](#add-your-own-rules). Built-in checks cannot be removed individually, but you can [disable each layer](#disable-or-uninstall) independently.

### Checks on each file edit

When Claude writes to a file, the plugin scans the new content for known risky patterns. This is a pattern match with no model call, so it adds no usage cost.

Example pattern categories:

* Dynamic code execution: `eval(`, `new Function`, `os.system`, `child_process.exec`
* Unsafe deserialization: `pickle`
* DOM injection: `dangerouslySetInnerHTML`, `.innerHTML =`, `document.write`
* Workflow files: edits under `.github/workflows/`, which can grant repository-level permissions

The check runs after the edit lands and appends the warning to Claude's context for the next step. Each warning fires once per pattern per file per session, so repeat matches in the same file do not flood the conversation.
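
The once-per-pattern-per-file rule amounts to remembering `(pattern, file)` pairs for the session. This is a minimal sketch that uses the example patterns listed on this page as plain substrings; `EditScanner` is hypothetical, and the plugin's real pattern list and matching logic may differ.

```python
# Assumption: the example patterns are matched as plain substrings.
PATTERNS = [
    "eval(", "new Function", "os.system", "child_process.exec",
    "pickle", "dangerouslySetInnerHTML", ".innerHTML =", "document.write",
]


class EditScanner:
    """Hypothetical per-session scanner that warns once per pattern per file."""

    def __init__(self):
        self._seen = set()  # (pattern, path) pairs already reported

    def scan(self, path, content):
        hits = [p for p in PATTERNS if p in content]
        # Workflow files are flagged by location rather than by content.
        if ".github/workflows/" in path.replace("\\", "/"):
            hits.append("workflow file")
        fresh = [h for h in hits if (h, path) not in self._seen]
        self._seen.update((h, path) for h in fresh)
        return fresh


scanner = EditScanner()
first = scanner.scan("app.py", "eval(data)")   # ["eval("]
repeat = scanner.scan("app.py", "eval(more)")  # [] because this pair was reported
other = scanner.scan("cli.py", "eval(data)")   # ["eval("] for a different file
```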

You can [add your own patterns](#add-custom-per-edit-patterns) to this layer with a `security-patterns.yaml` file.

### Checks at the end of each turn

A turn is one round of Claude responding: you send a message, Claude works and replies, and the turn ends. After each turn, the plugin computes a git diff of everything that changed in the working tree during the turn, including changes from Claude's edit tools, Bash commands, and subagents, and sends it to a separate Claude review focused on security. The review runs in the background, so Claude's reply is not delayed. If the review finds issues, Claude is re-prompted with the findings and addresses them as a follow-up.

This catches issues a string match cannot, such as:

* Authorization bypass
* Insecure direct object references
* Injection
* Server-side request forgery
* Weak cryptography
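
An insecure direct object reference shows why a string match is not enough. In this sketch, both queries are parameterized and contain no risky call, so only reasoning about who owns the record separates them. The table, rows, and function names are hypothetical, and the second function is one plausible fix, not necessarily the one Claude would write.

```python
import sqlite3


def make_db():
    """Build a hypothetical in-memory table with two users' invoices."""
    db = sqlite3.connect(":memory:")
    db.execute("CREATE TABLE invoices (id INTEGER, owner TEXT, total INTEGER)")
    db.executemany(
        "INSERT INTO invoices VALUES (?, ?, ?)",
        [(1, "alice", 120), (2, "bob", 75)],
    )
    return db


def get_invoice_unsafe(db, user, invoice_id):
    # Vulnerable: `user` is ignored, so any caller can read any invoice by ID.
    return db.execute(
        "SELECT total FROM invoices WHERE id = ?", (invoice_id,)
    ).fetchone()


def get_invoice(db, user, invoice_id):
    # Fixed: the row is returned only when the caller owns it.
    return db.execute(
        "SELECT total FROM invoices WHERE id = ? AND owner = ?",
        (invoice_id, user),
    ).fetchone()
```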

You see both the finding and Claude's resolution directly in your session. The review covers up to 30 changed files per turn and fires at most three times in a row before yielding back to you.

### Checks on each commit or push Claude makes

When Claude runs `git commit` or `git push` through its Bash tool, the plugin runs a deeper agentic review of the change in the background. This review reads surrounding code, including callers, sanitizers, and related files, to decide whether a finding is real before reporting it. The extra context keeps false positives low on patterns that look dangerous in isolation but are safe in your codebase.
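
As an illustration, the `build_query` function in this sketch looks like SQL injection when read alone, because it interpolates a string into a query. A reviewer that also reads its caller can see that only allowlisted column names reach it. All names here are hypothetical, and the code is safe only under the assumption that `list_users_query` is the sole caller.

```python
SORTABLE_COLUMNS = {"name", "created_at"}  # hypothetical allowlist


def build_query(column):
    # Looks injectable in isolation: `column` is interpolated into SQL.
    return f"SELECT id, name FROM users ORDER BY {column}"


def list_users_query(requested_sort):
    # Assumption: this is the only caller, and it rejects unknown columns first.
    if requested_sort not in SORTABLE_COLUMNS:
        raise ValueError("unsupported sort column")
    return build_query(requested_sort)
```

A second caller that skips the allowlist would make the same `build_query` line a real finding, which is why reading callers matters.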

This layer fires only on commits and pushes Claude makes through its Bash tool. Commits you run from your own shell, including through the `!` shell escape inside a session, are not reviewed. Commit and push reviews are capped at 20 per rolling hour. If the review finds nothing, or only repeats what the end-of-turn review already reported, Claude is not re-prompted and this layer produces no visible output.
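
A rolling-hour cap can be modeled as a sliding window of review start times. This is a minimal sketch rather than the plugin's implementation: `RollingCap` is hypothetical.

```python
import time
from collections import deque


class RollingCap:
    """Hypothetical sliding-window limit: at most `limit` starts per `window` seconds."""

    def __init__(self, limit=20, window=3600.0, clock=time.monotonic):
        self.limit, self.window, self.clock = limit, window, clock
        self._starts = deque()

    def try_acquire(self):
        now = self.clock()
        # Drop starts that have aged out of the window.
        while self._starts and now - self._starts[0] >= self.window:
            self._starts.popleft()
        if len(self._starts) >= self.limit:
            return False
        self._starts.append(now)
        return True
```

Unlike a cap that resets on the hour, each slot frees up one hour after the review that used it started.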

### Review independence and limits

The plugin does not ask the same Claude instance that wrote the code to grade itself. The per-edit check is a deterministic string match with no model involved. The end-of-turn and commit reviews run as a separate Claude call with a fresh context and a security-focused prompt: the reviewer starts from the diff, has no investment in the original approach, and is instructed only to find problems.

None of the layers block writes or commits. Findings reach the writing Claude as instructions, Claude addresses them in the conversation, and the review model can miss issues. Treat the plugin as one layer of defense in depth, not a complete security solution. See [How this fits with other security tools](#how-this-fits-with-other-security-tools).

## Add your own rules

The plugin has two extension points: a Markdown guidance file for the model-backed reviews, and a YAML or JSON patterns file for the per-edit string match. Both are additive. You can add checks but cannot disable built-in ones from these files.

### Add guidance for the model-backed reviews

Create `.claude/claude-security-guidance.md` in your project and describe your threat model and review checklist in plain language. The model-backed reviews load it as additional context alongside the built-in vulnerability checklist.

The following example is for a web service with role-gated admin routes and a customer-data logging policy:

```markdown .claude/claude-security-guidance.md theme={null}
# Security guidance for this repo

- Do not log `customer_id` or `account_number` at INFO level or above.
- All routes under `/admin` must call `require_role("admin")` before any database read.
- Use `crypto.timingSafeEqual` for token comparison instead of `===`.
```

These rules are guidance for the reviewer, not deterministic guardrails. The plugin surfaces violations as findings for Claude to fix, but it does not block writes or guarantee every violation is caught. The guidance is additive only: a rule that says to ignore a vulnerability class does not suppress those findings. For hard enforcement, pair the plugin with a [hook that blocks the edit](/docs/en/hooks-guide#block-edits-to-protected-files) or a CI check.
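
For example, a CI step could enforce the logging rule from the sample guidance deterministically. This is a minimal sketch, assuming a Python codebase that logs through method calls such as `logger.info(...)`; the script and its function names are hypothetical. It sees only variables and attributes passed directly to the call, so aliased values and dictionary keys slip past it.

```python
import ast
import sys
from pathlib import Path

SENSITIVE = {"customer_id", "account_number"}
# Assumption: these method names cover INFO level and above.
LEVELS = {"info", "warning", "error", "exception", "critical"}


def violations(source):
    """Return sorted (line, name) pairs where a sensitive name is logged."""
    found = set()
    for node in ast.walk(ast.parse(source)):
        if not (isinstance(node, ast.Call) and isinstance(node.func, ast.Attribute)):
            continue
        if node.func.attr not in LEVELS:
            continue
        # Walk every argument, which also covers expressions inside f-strings.
        for arg in node.args + [kw.value for kw in node.keywords]:
            for sub in ast.walk(arg):
                if isinstance(sub, ast.Name) and sub.id in SENSITIVE:
                    found.add((node.lineno, sub.id))
                elif isinstance(sub, ast.Attribute) and sub.attr in SENSITIVE:
                    found.add((node.lineno, sub.attr))
    return sorted(found)


def main(paths):
    failed = False
    for path in paths:
        for line, name in violations(Path(path).read_text(encoding="utf-8")):
            print(f"{path}:{line}: {name} logged at INFO or above")
            failed = True
    return 1 if failed else 0


if __name__ == "__main__" and len(sys.argv) > 1:
    sys.exit(main(sys.argv[1:]))  # a nonzero exit fails the CI step
```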

### Add custom per-edit patterns

Create `.claude/security-patterns.yaml` to add regex or substring rules to the [per-edit pattern check](#on-each-file-edit). These run as deterministic string matches alongside the built-in patterns:

```yaml .claude/security-patterns.yaml theme={null}
patterns:
  - rule_name: internal_api_key
    substrings: ["sk_live_", "AKIA"]
    reminder: "Hardcoded API key prefix. Load credentials from the secret manager."
  - rule_name: tenant_unfiltered_query
    regex: "\\.objects\\.all\\(\\)"
    paths: ["**/src/tenants/**"]
    reminder: "Multi-tenant code must filter by org_id."
```

| Field | Type | Description |
| :- | :- | :- |
| `rule_name` | string | Identifier shown in the warning |
| `reminder` | string | Warning text appended to Claude's context, capped at 1 KB |
| `regex` | string | Python regex matched against the edited content |
| `substrings` | list | Literal substrings; provide this or `regex` |
| `paths` | list | Optional glob patterns; the rule applies only to matching files. Globs match against the full file path, so prefix project-relative patterns with `**/` |
| `exclude_paths` | list | Optional glob patterns to skip; same matching as `paths` |
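
To try a rule before relying on it, you can approximate how these fields combine. This is a minimal sketch; the plugin's matcher may differ, and `rule_matches` and the sample path are hypothetical.

```python
import re
from fnmatch import fnmatchcase


def rule_matches(rule, path, content):
    """Hypothetical approximation of one custom rule applied to one edit."""
    # Globs are tested against the full path.
    includes = rule.get("paths")
    if includes and not any(fnmatchcase(path, g) for g in includes):
        return False
    if any(fnmatchcase(path, g) for g in rule.get("exclude_paths", [])):
        return False
    if "regex" in rule:
        return re.search(rule["regex"], content) is not None
    return any(s in content for s in rule.get("substrings", []))


path = "/home/dev/app/src/tenants/views.py"  # hypothetical full path
code = "rows = Order.objects.all()"
rule = {"regex": r"\.objects\.all\(\)", "paths": ["**/src/tenants/**"]}

with_prefix = rule_matches(rule, path, code)  # True
without_prefix = rule_matches(dict(rule, paths=["src/tenants/**"]), path, code)  # False
```

The last line shows why the `**/` prefix matters: without it, the glob cannot match the leading directories of the full path.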

The plugin also reads `.claude/security-patterns.yml` and `.claude/security-patterns.json` with the same schema. JSON works on any Python install. The YAML forms require PyYAML to be importable, which the plugin does not install for you. The plugin loads up to 50 custom rules and skips regexes that look prone to catastrophic backtracking.
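
To avoid the PyYAML dependency, you can generate the JSON form and check it against the documented limits first. This sketch prints the JSON equivalent of the YAML example. The `lint` helper is hypothetical, and it does not detect catastrophic backtracking.

```python
import json
import re

RULES = {
    "patterns": [
        {
            "rule_name": "internal_api_key",
            "substrings": ["sk_live_", "AKIA"],
            "reminder": "Hardcoded API key prefix. Load credentials from the secret manager.",
        },
        {
            "rule_name": "tenant_unfiltered_query",
            "regex": r"\.objects\.all\(\)",
            "paths": ["**/src/tenants/**"],
            "reminder": "Multi-tenant code must filter by org_id.",
        },
    ]
}


def lint(doc):
    """Hypothetical check; returns a list of problems, empty when none are found."""
    rules = doc.get("patterns", [])
    problems = []
    if len(rules) > 50:
        problems.append("more than 50 rules")
    for index, rule in enumerate(rules):
        name = rule.get("rule_name", f"#{index}")
        if "regex" not in rule and "substrings" not in rule:
            problems.append(f"{name}: needs regex or substrings")
        if len(rule.get("reminder", "").encode("utf-8")) > 1024:
            problems.append(f"{name}: reminder over 1 KB")
        try:
            re.compile(rule.get("regex", ""))
        except re.error:
            problems.append(f"{name}: invalid regex")
    return problems


if not lint(RULES):
    print(json.dumps(RULES, indent=2))
```

Redirect the output to `.claude/security-patterns.json`. Generating the file also handles the backslash escaping that regexes need in JSON.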

### Rule file lookup locations

The plugin looks for `claude-security-guidance.md` and `security-patterns.yaml` in the same locations, independently of how the plugin was enabled:

| Scope | Path | Notes |
| :- | :- | :- |
| User | `~/.claude/claude-security-guidance.md` | Applies to every project on your machine |
| Project | `.claude/claude-security-guidance.md` | Checked in with the repository |
| Project local | `.claude/claude-security-guidance.local.md` | For personal overrides; add it to your `.gitignore` |

The plugin loads every file that exists in these locations and concatenates them, with a combined cap of 8 KB for the guidance file. Administrators can distribute organization-wide rules by pushing the user-scope file to `~/.claude/` through device management. `security-patterns.yaml` uses the same three scopes.
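
Because the cap applies to the combined guidance, three small files can still exceed it together. This minimal sketch adds up the files that exist; the helper name is hypothetical, and it assumes 8 KB means 8192 bytes and ignores any separators the plugin may insert between files.

```python
from pathlib import Path

CAP_BYTES = 8 * 1024  # assumption: 8 KB is 8192 bytes


def guidance_budget(project, home=None):
    """Hypothetical helper: return (total bytes, whether the total fits the cap)."""
    home = Path(home) if home else Path.home()
    project = Path(project)
    candidates = [
        home / ".claude" / "claude-security-guidance.md",           # user
        project / ".claude" / "claude-security-guidance.md",        # project
        project / ".claude" / "claude-security-guidance.local.md",  # project local
    ]
    total = sum(p.stat().st_size for p in candidates if p.is_file())
    return total, total <= CAP_BYTES
```

Call `guidance_budget(".")` from the repository root after editing any of the three files.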

## Usage cost

The [per-edit pattern check](#on-each-file-edit) makes no model call and adds no cost. The [end-of-turn](#at-the-end-of-each-turn) and [commit](#on-each-commit-or-push-claude-makes) reviews each spend additional model usage that counts toward your [usage](/docs/en/costs) like any other Claude request. The commit review is agentic and may take several model turns per commit. Expect roughly one review call per turn that changes files and one deeper review per commit, both subject to the caps above.
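
As a rough way to count reviews for a session, the following sketch applies that rule of thumb. The function and the sample numbers are hypothetical. It approximates the rolling cap with fixed one-hour buckets, which can overcount commit reviews, and it ignores follow-up end-of-turn reviews, so treat the result as an estimate of review count, not cost.

```python
COMMIT_CAP_PER_HOUR = 20


def estimate_reviews(turns_with_changes, commits_per_hour):
    """Hypothetical estimate of how many reviews a session triggers."""
    # Assumption: fixed hourly buckets stand in for the rolling window.
    commit_reviews = sum(min(n, COMMIT_CAP_PER_HOUR) for n in commits_per_hour)
    return {"end_of_turn": turns_with_changes, "commit": commit_reviews}


# Hypothetical session: 12 turns changed files, with 3 then 25 commits or pushes per hour.
estimate = estimate_reviews(12, [3, 25])  # {"end_of_turn": 12, "commit": 23}
```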

By default, both reviews run on a Claude Opus model. Set `SECURITY_REVIEW_MODEL` to choose a different model for the end-of-turn review and `SG_AGENTIC_MODEL` for the commit review.

The plugin is available on all plans.

## Disable or uninstall

To turn off individual layers while keeping the rest, set the matching environment variable:

| Variable | Effect |
| :- | :- |
| `ENABLE_PATTERN_RULES=0` | Disable the [per-edit pattern check](#on-each-file-edit) |
| `ENABLE_STOP_REVIEW=0` | Disable the [end-of-turn diff review](#at-the-end-of-each-turn) |
| `ENABLE_COMMIT_REVIEW=0` | Disable the [commit and push review](#on-each-commit-or-push-claude-makes) |
| `ENABLE_CODE_SECURITY_REVIEW=0` | Disable all model-backed reviews at once |
| `SECURITY_GUIDANCE_DISABLE=1` | Disable the plugin entirely without uninstalling |
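
The variables overlap, so it can help to see which layers stay on for a given environment. This is a minimal sketch of the table; `active_layers` and the layer names are hypothetical.

```python
import os


def active_layers(env=os.environ):
    """Hypothetical helper: list the layers left on by these variables."""
    if env.get("SECURITY_GUIDANCE_DISABLE") == "1":
        return []
    model_reviews = env.get("ENABLE_CODE_SECURITY_REVIEW") != "0"
    layers = []
    if env.get("ENABLE_PATTERN_RULES") != "0":
        layers.append("per-edit")
    if model_reviews and env.get("ENABLE_STOP_REVIEW") != "0":
        layers.append("end-of-turn")
    if model_reviews and env.get("ENABLE_COMMIT_REVIEW") != "0":
        layers.append("commit")
    return layers
```

For example, `active_layers({"ENABLE_CODE_SECURITY_REVIEW": "0"})` returns `["per-edit"]`, which keeps only the layer that adds no usage cost.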

To pause the plugin in your user scope:

```text theme={null}
/plugin disable security-guidance@claude-plugins-official
```

To remove it from your user scope:

```text theme={null}
/plugin uninstall security-guidance@claude-plugins-official
```

If the plugin was enabled through a project's `.claude/settings.json`, uninstalling it from `/plugin` writes an override to your `.claude/settings.local.json` rather than editing the checked-in file, so the plugin stays off for you and teammates are unaffected. The same dialog also offers to uninstall the plugin for everyone by removing it from the shared `.claude/settings.json`. If the plugin was enabled through [managed settings](/docs/en/admin-setup), `/plugin` refuses both **Disable plugin** and **Uninstall**.

## How the plugin integrates with Claude Code

The plugin is built entirely on [hooks](/docs/en/hooks), the mechanism for running your own code at specific points in Claude's loop. It registers:

| Hook event | Purpose |
| :- | :- |
| `SessionStart` | Bootstrap the plugin's Python environment |
| `UserPromptSubmit` | Capture the working-tree baseline that the end-of-turn review diffs against |
| `PostToolUse` on `Edit`, `Write`, and `NotebookEdit` | Per-edit pattern match |
| `Stop` | End-of-turn diff review, run in the background |
| `PostToolUse` on `Bash`, filtered to `git commit` and `git push` | Commit and push review, run in the background |

If you build your own hooks, the [plugin's source](https://github.com/anthropics/claude-plugins-official/tree/main/plugins/security-guidance) is a working example of running a separate model call from a hook and feeding the result back to the session.
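
For a smaller starting point, this sketch shows the shape of a `PostToolUse` hook that adds a warning to Claude's context, without the model call. It is not the plugin's code. The input fields (`hook_event_name`, `tool_input`, `content`, `new_string`, `new_source`) and the `hookSpecificOutput.additionalContext` output are assumptions to verify against the [hooks reference](/docs/en/hooks), and the `--hook` flag is hypothetical.

```python
import json
import sys

RISKY = ("eval(", "os.system")


def handle(event):
    """Return hook output with a warning, or None when nothing matches."""
    if event.get("hook_event_name") != "PostToolUse":
        return None
    tool_input = event.get("tool_input", {})
    # Assumption: Write, Edit, and NotebookEdit put new text in these fields.
    text = (
        tool_input.get("content")
        or tool_input.get("new_string")
        or tool_input.get("new_source")
        or ""
    )
    hits = [p for p in RISKY if p in text]
    if not hits:
        return None
    # Assumption: additionalContext is appended to Claude's context.
    return {
        "hookSpecificOutput": {
            "hookEventName": "PostToolUse",
            "additionalContext": "Risky pattern in edit: " + ", ".join(hits),
        }
    }


# Hypothetical flag so the script reads stdin only when run as a hook.
if __name__ == "__main__" and "--hook" in sys.argv:
    output = handle(json.load(sys.stdin))
    if output:
        print(json.dumps(output))
```

Keeping the logic in `handle` lets you test it with plain dictionaries before registering the script as a hook.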

## How this fits with other security tools

The plugin is one layer in a defense-in-depth approach. It catches issues earliest, while code is still in the editor, but it is not a guarantee and does not replace later checks. A typical stack:

| Stage | Tool | What it covers |
| :- | :- | :- |
| In session | Security guidance plugin | Common vulnerabilities in code Claude writes, fixed in the same session |
| On demand, single pass | [`/security-review`](/docs/en/commands#all-commands) | One-time security pass on the current branch, run when you ask |
| On demand, deep scan | [Claude Security plugin](/docs/en/claude-security) | Multi-agent vulnerability scan of a repository or diff, with independently reviewed findings and patches |
| On pull request | [Code Review](/docs/en/code-review), Team and Enterprise plans | Multi-agent correctness and security review with full codebase context |
| In CI | Your existing static analysis and dependency scanners | Language-specific rules, supply-chain checks, and policy enforcement the plugin does not attempt |

To find security issues in code you already have, rather than in changes Claude is writing, ask Claude in a session to review a specific file or directory for vulnerabilities. For a deeper multi-agent scan of the whole repository, use the [Claude Security plugin](/docs/en/claude-security). [`/security-review`](/docs/en/commands#all-commands) covers only the changes on your current branch. In every case, the review reads the source code in your checkout, not a running site or deployed service.

## Troubleshooting

The plugin writes runtime diagnostics to `~/.claude/security/log.txt`. Check there first if reviews are not appearing.

Common reasons a review layer skips:

* The directory is not a git repository: the end-of-turn and commit reviews require git state and skip outside a repository
* The session has no Anthropic authentication and no third-party provider configured: the model-backed reviews skip and only the per-edit pattern check runs
* A `security-patterns.yaml` file is present but PyYAML is not importable: the file is ignored. Use `security-patterns.json` instead
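
You can check the first and third causes locally. This is a minimal sketch with hypothetical function names: it does not check authentication, it looks only at project-scope YAML files, and it tests PyYAML in the interpreter that runs the script, which may not be the one the plugin uses.

```python
import importlib.util
import subprocess
from pathlib import Path


def in_git_repo(path):
    """Return True when `path` is inside a git working tree."""
    try:
        result = subprocess.run(
            ["git", "-C", str(path), "rev-parse", "--is-inside-work-tree"],
            capture_output=True, text=True,
        )
    except FileNotFoundError:
        return False  # git is not installed
    return result.returncode == 0 and result.stdout.strip() == "true"


def skip_reasons(is_repo, yaml_rules_present, has_pyyaml):
    """Hypothetical helper: map local facts to likely skip reasons."""
    reasons = []
    if not is_repo:
        reasons.append("not a git repository")
    if yaml_rules_present and not has_pyyaml:
        reasons.append("YAML rules ignored: PyYAML not importable")
    return reasons


def diagnose(project):
    claude_dir = Path(project) / ".claude"
    yaml_present = any(
        (claude_dir / name).is_file()
        for name in ("security-patterns.yaml", "security-patterns.yml")
    )
    # Assumption: this interpreter sees the same packages as the plugin's.
    has_pyyaml = importlib.util.find_spec("yaml") is not None
    return skip_reasons(in_git_repo(project), yaml_present, has_pyyaml)


if __name__ == "__main__":
    for reason in diagnose(Path.cwd()):
        print(reason)
```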

## Related resources

To go deeper on the pieces this page touches:

* [Code Review](/docs/en/code-review): set up the PR-time multi-agent review
* [Automate actions with hooks](/docs/en/hooks-guide): build your own checks at the same lifecycle points
* [Find plugins in the official marketplace](/docs/en/plugins/anthropic-marketplaces#find-plugins-in-the-official-marketplace): where to browse the other official plugins