# Manage sessions
Source: https://code.claude.com/docs/en/sessions

Name, resume, branch, and switch between Claude Code conversations. Covers `--continue`, `--resume`, `--from-pr`, the `/resume` picker, session naming, exporting transcripts, and where transcripts are stored.

A [session](/docs/en/glossary#session) is a saved conversation tied to a project directory. Claude Code stores it locally as you work, so you can resume where you left off, branch to try a different approach, or switch between tasks.

The VS Code extension [shares the CLI's conversation history](/docs/en/vs-code-settings#continue-a-conversation-in-the-cli), and the [desktop app](/docs/en/desktop#work-in-parallel-with-sessions) can [resume a CLI session](/docs/en/desktop#coming-from-the-cli). This page covers the CLI. For cloud sessions, see [Use Claude Code in the cloud](/docs/en/claude-code-on-the-web).

## Resume a session

Claude Code saves each session to a [local transcript file](#export-and-locate-session-data) as you work, so you can return to it after exiting or running `/clear`. Use these entry points:

| Command | What it does |
| :- | :- |
| `claude --continue` | Reopens the most recent session in the current directory |
| `claude --resume` | Opens the [session picker](#use-the-session-picker) |
| `claude --resume <name>` | Resumes the named session directly |
| `claude --resume <session-id>` | Resumes the [session with that ID](#resume-by-session-id-or-name) |
| `claude --resume <transcript-path>` | Resumes the session stored in the `.jsonl` [transcript file](#where-transcripts-are-stored) at that absolute path |
| `claude --from-pr <number>` | Opens the session picker filtered to sessions linked to that pull request |
| `/resume` | Switches to a different session from inside an active session |
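
If you alternate between these entry points often, a small wrapper can pick one for you. This is a minimal sketch; `resume_session` is a hypothetical helper name, not a Claude Code command.

```bash theme={null}
# Hypothetical helper: resume the given name, ID, or transcript path,
# or fall back to the most recent session in the current directory.
resume_session() {
  if [ -n "${1:-}" ]; then
    claude --resume "$1"
  else
    claude --continue
  fi
}

# Usage:
#   resume_session auth-refactor
#   resume_session
```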

### Resume a running background session

When the conversation you resume with `claude --resume` or `/resume` belongs to a [background session](/docs/en/agent-view) that is still running, Claude Code opens the running session itself. With `--bg` on the command line, the resume is a [background dispatch](/docs/en/agent-view#from-your-shell) instead. Before v2.1.285, Claude Code refused and told you to open the session with `claude attach <id>`, or to stop it with `claude stop <id>` first.

* **From your shell**: `claude --resume <session>` runs [`claude attach`](/docs/en/agent-view#attach-to-a-session) on that session in the same terminal instead of loading the transcript itself. A prompt you pass on the command line, as in `claude --resume <session> "check the tests too"`, goes to the session as its next turn first, and Claude Code prints `Sent your prompt to the background session (<id>); opening it…` before attaching. `claude -p --resume <session> "prompt"` typed at a terminal does the same, so `-p` doesn't keep that run non-interactive.

  Claude Code doesn't open the session when the command line has any of these:

  * Piped or redirected input or output
  * Flags that configure the session, such as `--permission-mode`, `--model`, or `--settings`
  * Flags that read the output, such as `--output-format json` or `--json-schema`
  * Flags that limit or rewind the run, such as `--max-turns` or `--max-budget-usd`

  With any of these, or when [agent view is turned off](/docs/en/agent-view#turn-off-agent-view), Claude Code sends nothing, prints how to open or stop the running session, and exits with status 1. Add `--fork-session` to resume a copy of the conversation instead. If agent view is on, you can continue the conversation itself with your flags applied: run `claude stop <id>` and then repeat the command.

  A prompt that starts with `/` or `!` isn't sent, and neither is any prompt while the session waits on your answer to a question. In both cases Claude Code doesn't open the session, and the message includes `Your prompt was not sent to it` with the reason.
* **From inside a session**: `/resume` moves your current conversation to the background and attaches this terminal to the running session, printing `Opening "<title>", running in the background (<id>)`. Press `←` on an empty prompt to return to agent view, which also lists the conversation you left.

  When the current conversation can't move to the background, `/resume` prints how to open or stop the running session instead. For example, this happens when you're already attached to a background session or session persistence is off.
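
A script that needs JSON output from a session that may still be running has two ways forward: work on a copy, or stop the session first. The sketch below shows both. The function names are hypothetical, and it takes the ID for `claude stop` separately from the value for `--resume` rather than assuming they're the same string.

```bash theme={null}
# Hypothetical helper: ask a copy of the conversation, leaving the
# running background session alone.
ask_copy() {
  claude -p --resume "$1" --fork-session --output-format json "$2"
}

# Hypothetical helper: stop the background session, then continue the
# conversation itself. Arguments: background ID, session, prompt.
stop_and_ask() {
  # Send the stop message to stderr so stdout carries only the JSON result.
  claude stop "$1" >&2 || return 1
  claude -p --resume "$2" --output-format json "$3"
}
```

`ask_copy` doesn't interrupt work in progress, but the exchange lands in a new session instead of the original one.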

### What a resumed session restores

When Claude Code loads a conversation from its transcript, the resumed session restores the conversation along with the state saved in it:

* Conversation history: the messages, tool calls, and results. If the session was [compacted](/docs/en/context-window#what-survives-compaction), Claude continues with the last compaction's summary, the messages that compaction left unsummarized, and every message since.
* Model: with `claude --resume` or `--continue`, the session continues on the model it was using, except in the cases in [Which model a resumed session uses](/docs/en/model-config#which-model-a-resumed-session-uses).
* Permission mode: restored when you resume from a terminal, without `-p`, using `claude --continue`, `claude --resume <session-id>`, or `claude --resume <name>` with a name that matches one session. [Permission mode on resume](#permission-mode-on-resume) lists the exceptions and also covers the session picker, `/resume`, and resuming with `claude -p`. Pass `--permission-mode` or `--dangerously-skip-permissions` to override the restored mode.
* Active goal: a [goal](/docs/en/goal#resume-with-an-active-goal) that was still active when the session ended carries over.
* Session-scoped scheduled tasks: restored, with [exceptions](/docs/en/scheduled-tasks#limitations). Background Bash and monitor tasks aren't restored.
* Background work: a [background subagent](/docs/en/sub-agents#run-subagents-in-foreground-or-background), background Bash command, or [workflow](/docs/en/workflows) that ended with the previous process shows up in the resumed transcript as a note that it didn't finish.

#### Flags to pass again when you resume

> [!NOTE]
>
> Don't repeat launch flags when you reopen a [background session](/docs/en/agent-view#what-persists-across-restarts) while it runs, or when you resume it by full session ID with `--bg` after it stops.

For any other `claude --continue` or `claude --resume`, pass [flags](/docs/en/cli-reference#cli-flags) such as these again, because Claude Code doesn't restore them:

* **MCP servers**: `--mcp-config`
* **Plugins**: `--plugin-dir`
* **Directories**: `--add-dir`, as in `claude --continue --add-dir ../shared`. Use `--add-dir` for directories you added with `/add-dir` too.
* **Extra settings**: `--settings`
* **Fallback models**: `--fallback-model`
* **Tool access**: `--tools`, `--allowedTools`, `--disallowedTools`
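
One way to avoid forgetting these flags is to keep them in a wrapper that you use for both new and resumed sessions. In this sketch, `claude_project` and the two JSON file names are hypothetical; substitute your own.

```bash theme={null}
# Hypothetical wrapper: pass your arguments first, then the launch flags
# that Claude Code doesn't restore. The JSON file names are placeholders.
claude_project() {
  claude "$@" \
    --mcp-config ./mcp.json \
    --settings ./team-settings.json \
    --add-dir ../shared
}

# Usage:
#   claude_project               # new session
#   claude_project --continue    # resumed session, same flags
```

Run `claude` directly, without the wrapper, to reopen a background session that is still running.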

For `--system-prompt` and `--append-system-prompt`, see [System prompt flags in resumed conversations](/docs/en/cli-reference#system-prompt-flags-in-resumed-conversations).

#### Permission mode on resume

The permission mode a resumed session starts in depends on how you resume it. The cases below apply when Claude Code loads the conversation from its transcript. When you [open a background session that is still running](#resume-a-running-background-session) instead, that session keeps its current permission mode.

* Terminal: `claude --continue`, `claude --resume <session-id>`, or `claude --resume <name>` when the name matches one session, without `-p`. Claude Code restores the permission mode the session was in, except in the cases listed in the table below. Pass `--permission-mode` or `--dangerously-skip-permissions` to override the restored mode.
* Non-interactive: `claude -p --resume` or `claude -p --continue`. Claude Code starts the run in the permission mode a new `claude -p` run would start in, except that a session that ended in plan mode resumes in plan mode under the [conditions below](#resume-in-plan-mode-with-p).
* VS Code: the extension's chat panel. The table covers only a conversation that ended in plan mode; for the rest, see [resume past conversations](/docs/en/vs-code-guide#resume-past-conversations).
* Session picker at launch: a session you select from the [session picker](#use-the-session-picker), whether you opened it with `claude --resume` alone, `claude --from-pr`, or a name that matches more than one session. Claude Code starts the session in the permission mode it would start a new session in from the same command line, except that a session that ended in plan mode resumes in plan mode. If you pass `--permission-mode`, `--dangerously-skip-permissions`, or `--fork-session`, Claude Code doesn't restore plan mode. No other stored permission mode is restored.
* `/resume` inside a session, with or without an argument: the conversation you switch to continues in your current session's permission mode. The exception is a conversation that ended in plan mode, which resumes in plan mode even if you launched Claude Code with `--permission-mode` or `--dangerously-skip-permissions`. If that conversation was already open earlier in this run of Claude Code, such as the conversation you started in or one you left with `/clear` or `/resume`, it continues in your current permission mode instead.

If plan mode doesn't come back when you resume from the command line or with `/resume`, also check for these causes:

* A [deny rule](/docs/en/permissions#manage-permissions) removes the [`ExitPlanMode`](/docs/en/tools-reference) tool
* The [`permissions.denyInsteadOfPrompting`](/docs/en/settings-reference#permissions-denyinsteadofprompting) setting is on

Restoring plan mode on the non-interactive and VS Code paths requires Claude Code v2.1.246 or later. Each row in the table below shows the permission mode the session ended in, the path you resume it by (terminal, non-interactive, or VS Code), and the permission mode the resumed session starts in.

| Session ended in | How you resume | Permission mode after you resume |
| :- | :- | :- |
| `bypassPermissions` | Terminal | The permission mode a new session would start in. To [bypass permissions](/docs/en/permission-modes#skip-all-checks-with-bypasspermissions-mode) again, enable it at launch with one of its launch flags or `permissions.defaultMode: "bypassPermissions"` in [user, `--settings`, or managed settings](/docs/en/settings-reference#permissions-defaultmode) |
| `plan` | Terminal | Plan mode. With `--fork-session`, the permission mode a new session would start in |
| `plan` | Terminal, when a deny rule removes `ExitPlanMode` or `permissions.denyInsteadOfPrompting` is on | The permission mode a new session would start in |
| `auto` | Terminal | `auto`, only when your account still meets the [auto mode requirements](/docs/en/permission-modes#eliminate-prompts-with-auto-mode) |
| Manual | Terminal | Manual when a new session would start in auto mode from the [built-in default](/docs/en/permission-modes#which-mode-a-session-starts-in). When a `defaultMode` from a settings file [takes effect](/docs/en/permission-modes#which-mode-a-session-starts-in), Claude Code starts the resumed session in that mode instead |
| `plan` | Non-interactive, under the [conditions below](#resume-in-plan-mode-with-p) | Plan mode |
| Any mode | Non-interactive, in any other case | The permission mode a new `claude -p` run would start in |
| `plan` | VS Code | Plan mode, with [the exceptions for VS Code](/docs/en/vs-code-troubleshooting#plan-mode-is-off-after-you-resume) |
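
If you'd rather not depend on these rules when resuming from a terminal, you can name the mode yourself. This minimal sketch assumes the session isn't running in the background; `resume_in_mode` is a hypothetical helper name.

```bash theme={null}
# Hypothetical helper: resume a session and override the restored
# permission mode. Arguments: session name or ID, permission mode.
resume_in_mode() {
  claude --resume "$1" --permission-mode "$2"
}

# Usage:
#   resume_in_mode auth-refactor plan
```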

##### Resume in plan mode with `-p`

A `claude -p --resume` or `claude -p --continue` run resumes in plan mode only when all of these conditions hold:

* You pass [`--permission-prompt-tool`](/docs/en/cli-reference#cli-flags) and don't pass [`--permission-prompts none`](/docs/en/headless#turn-off-permission-prompts-in-unattended-runs), so that Claude Code can present the plan for approval
* [`permissions.denyInsteadOfPrompting`](/docs/en/settings-reference#permissions-denyinsteadofprompting) isn't on
* You don't pass `--permission-mode` or `--dangerously-skip-permissions`
* You don't pass `--fork-session`
* The run isn't started through [channels](/docs/en/channels)
* No [deny rule](/docs/en/permissions#manage-permissions) removes the `ExitPlanMode` tool
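
A command line that meets the flag-related conditions might look like the sketch below. The function name, the MCP tool name `mcp__approver__approve`, and `approver.json` are all hypothetical stand-ins for your own approval tool and the config that defines it.

```bash theme={null}
# Hypothetical helper: resume a session that ended in plan mode with -p.
# Arguments: session ID, prompt. The tool name and config file are placeholders.
resume_plan() {
  # No --permission-mode, --dangerously-skip-permissions, or --fork-session here.
  claude -p --resume "$1" \
    --permission-prompt-tool mcp__approver__approve \
    "$2" \
    --mcp-config ./approver.json
}
```

Check your deny rules and `permissions.denyInsteadOfPrompting` separately.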

### The "Resume this conversation?" dialog

If you see the "Resume this conversation?" dialog when resuming a session, its estimate is the share of your 5-hour usage limit that the saved conversation alone would use. The estimate doesn't count what you've already used.

On Pro, Max, and Ultra plans, the dialog can appear when you resume a long conversation [after a long break](/docs/en/prompt-caching#resuming-a-session) or on a different model. You use the estimated share when you type or send your first message after selecting **Resume**. Choose based on whether your next task still needs the saved conversation:

* **Resume**: keep working in the saved conversation.
* **Start a new conversation**: switch to work that doesn't need the saved conversation. To reopen it later, run [`/resume`](#use-the-session-picker) at the prompt. The estimate doesn't apply to your first message in the new conversation. If the option says that Claude can look up this conversation, you can still refer to earlier work in the new conversation.

> [!NOTE]
>
> If you see a different dialog with a **Resume from summary** option, select that option to use less of your limit by continuing from a saved [background summary](/docs/en/settings-reference#precomputecompactionenabled). If you select **Don't ask again** in that dialog, you also turn off the "Resume this conversation?" dialog.

### Answer the "This session belongs to another account" dialog

If you see "This session belongs to another account", "This session belongs to another organization", or "This session belongs to another workspace", your sign-in changed after the conversation started. If you stay on your current sign-in, that account receives the conversation's history, including files Claude read.

Choose a sign-in from the options the dialog offers:

* **The original sign-in**: select **Change login** and log in to the account and organization in the **Started as** row.
* **Your current sign-in**: to work in a copy of the conversation, select **Copy to … and continue**. To keep working in the original conversation, select **Continue, and don't ask again**.

If you select **Continue, and don't ask again**, your other sessions from the original sign-in can also share their history with your current account, with no dialog. To see the dialog again, remove the `approvedAccountMoves` key from [`~/.claude.json`](/docs/en/claude-directory#ce-claude-json).
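
You can remove the key in an editor or with `jq`. This sketch assumes that no running Claude Code process is writing to the file; `reset_account_dialog` is a hypothetical helper name.

```bash theme={null}
# Hypothetical helper: back up the file, then drop the key wherever it appears.
reset_account_dialog() {
  file="${1:-$HOME/.claude.json}"
  cp -p "$file" "$file.bak" || return 1
  # Rewrite the original only if jq parsed the backup successfully.
  updated=$(jq 'del(.. | objects | .approvedAccountMoves)' "$file.bak") || return 1
  printf '%s\n' "$updated" > "$file"
}
```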

### Where the session picker looks

Claude Code stores sessions per project directory. By default the session picker shows:

* Sessions from the current worktree, including [background sessions](/docs/en/agent-view), which are marked `bg` in the list
* Sessions started elsewhere that added the current directory with `/add-dir`

Use `Ctrl+W` to widen to all worktrees of the repository or `Ctrl+A` to widen to every project on this machine.

If you start an interactive session inside another one, such as in a terminal window that Claude opened, the nested session doesn't appear in the picker in terminals you opened yourself. `claude --continue` skips it there too.

* **To resume the session**: run `claude --resume <session-id>` with the ID from its [transcript file](#where-transcripts-are-stored) name. If the session [wasn't saved](/docs/en/errors#transcript-saving-is-off-child-session-marker), you can't resume it.
* **To see your next session in the picker**: set [`CLAUDE_CODE_FORCE_SESSION_PERSISTENCE=1`](/docs/en/env-vars) when you start it. Sessions in a tmux server that Claude started already appear in the picker.
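
To set the variable for a single launch without exporting it to the whole shell, prefix the command with it. In this minimal sketch, `claude_visible` is a hypothetical helper name.

```bash theme={null}
# Hypothetical helper: start a nested session that should appear in the picker.
claude_visible() {
  CLAUDE_CODE_FORCE_SESSION_PERSISTENCE=1 claude "$@"
}

# Usage:
#   claude_visible -n nested-task
```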

#### `/loop`, `-p`, Agent SDK, and background sessions

Sessions whose first prompt was a [`/loop`](/docs/en/scheduled-tasks#run-a-prompt-repeatedly-with-%2Floop) command don't appear in the picker, and `claude --continue` skips them too.

Claude Code leaves sessions created with [`claude -p`](/docs/en/headless) or the [Agent SDK](/docs/en/agent-sdk/overview) out of the session picker and out of `claude --continue`. You can still resume one by passing its session ID to `claude --resume <session-id>`. When you run [`claude -p --continue`](/docs/en/headless#continue-conversations), Claude Code includes `-p`, SDK, and `/loop` sessions.
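
Because the picker hides `-p` sessions, it helps to capture the ID when you start one. This sketch assumes `jq` is installed and that the JSON result names the field `session_id`; `start_headless` is a hypothetical helper name.

```bash theme={null}
# Hypothetical helper: run a prompt non-interactively and print only the session ID.
# Assumption: the JSON result has a top-level session_id field.
start_headless() {
  claude -p "$1" --output-format json | jq -r '.session_id'
}

# Usage:
#   id=$(start_headless "list the failing tests")
#   claude --resume "$id"
```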

`claude --continue` opens a [background session](/docs/en/agent-view) that has finished, but not one that is still running; opening finished background sessions requires Claude Code v2.1.257 or later. If your most recent conversation is one you [moved to the background](/docs/en/agent-view#send-the-session-to-the-background) and it is still running there, Claude Code exits with `Your most recent conversation is running in the background` and that session's ID. Attach to the session from [`claude agents`](/docs/en/agent-view#attach-to-a-session), or run `claude --resume` to pick another one.

#### Sessions in other worktrees and projects

When you select a session from another worktree of the same repository, Claude Code resumes it in place; when the session's own worktree no longer exists, Claude Code [resumes it in your current directory](/docs/en/worktrees#resume-a-worktree-session). When you select a session from an unrelated project, Claude Code copies a `cd` and resume command to your clipboard instead. If that project's directory no longer exists, Claude Code resumes the session in your current directory rather than copying a `cd` command that would fail.

Moving a session with [`/cd`](/docs/en/commands) relocates it to the new directory's project storage, so it appears in that directory's picker afterward.

#### Resume by session ID or name

You can run `claude --resume <session-id>` from any directory, so you can resume a session that started elsewhere or moved with [`/cd`](/docs/en/commands). Claude Code looks for the ID in this order:

1. The current project directory and its git worktrees
2. Every other project on this machine

The cross-project search resolves the ID only when exactly one other project holds a transcript with messages for it. If a hand-copied duplicate exists, Claude Code reports the session as not found rather than resuming an arbitrary copy. If no stored session matches the ID, Claude Code reports `No conversation found with session ID: <session-id>`.
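
To check whether duplicates are behind a failed lookup, you can list every transcript file named after the ID. This sketch assumes the [storage layout](#where-transcripts-are-stored) described on this page and only matches file names, so it isn't the lookup Claude Code itself runs; `find_transcript` is a hypothetical helper name.

```bash theme={null}
# Hypothetical helper: print each <project>/<session-id>.jsonl file for an ID.
find_transcript() {
  root="${CLAUDE_CONFIG_DIR:-$HOME/.claude}/projects"
  # Depth 2 matches projects/<project>/<session-id>.jsonl.
  find "$root" -mindepth 2 -maxdepth 2 -name "$1.jsonl"
}
```

If it prints more than one path, pass the one you want to `claude --resume <transcript-path>`.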

Resuming by name resolves across the current repository and its worktrees. Both forms look for an exact match and resume it directly even if it lives in a different worktree:

| Command | Exact match | Ambiguous name |
| :- | :- | :- |
| `claude --resume <name>` | Resumes directly | Opens the session picker with the name pre-filled as a search term |
| `/resume <name>` | Resumes directly | Reports an error; run `/resume` with no argument to open the session picker |

## Name your sessions

Give sessions descriptive names so they're findable in the session picker and resumable by name. This matters most when you're working on several tasks in parallel.

| When | How to set the name |
| :- | :- |
| At startup | `claude -n auth-refactor` |
| During a session | `/rename auth-refactor`. The name also appears on the prompt bar |
| From the session picker | Highlight a session and press `Ctrl+R` |
| On plan accept | Accepting a plan in [plan mode](/docs/en/permission-modes#analyze-before-you-edit-with-plan-mode) gives the session a generated title based on the plan unless you've already named it |
| From claude.ai or the Claude app | Rename a [Remote Control session](/docs/en/remote-control#connect-from-another-device); Claude Code applies the same name in the CLI. Requires Claude Code v2.1.221 or later |
| From the desktop app | Rename a session in the [desktop app](/docs/en/desktop#organize-and-find-sessions) |

Once you name a session through a CLI route or from claude.ai, return to it with `claude --resume <name>` or `/resume <name>`; a desktop-app session resumes in the [desktop app](/docs/en/desktop#work-in-parallel-with-sessions).
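
One possible convention is to name each session after its git branch, so the resume handle is predictable. This sketch assumes Git 2.22 or later and a checked-out branch; the function names are hypothetical, and replacing `/` with `-` is a cosmetic choice.

```bash theme={null}
# Hypothetical helper: turn feature/auth-refactor into feature-auth-refactor.
branch_session_name() {
  git branch --show-current | tr '/' '-'
}

# Start a session named after the current branch.
start_named() {
  claude -n "$(branch_session_name)"
}

# Resume it later by the same name.
resume_named() {
  claude --resume "$(branch_session_name)"
}
```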

Sessions you don't name still get two labels that Claude Code assigns. Only the generated title works as a resume handle:

* Default display name: the working directory's name plus a two-character suffix, for example `my-app-3f`, given to an interactive session when it starts. You see that name in listings of running sessions, such as [`claude agents --json`](/docs/en/agent-view#list-sessions-as-json) output, until a name you set or a generated title replaces it. Before v2.1.341, the default display name stayed until you named the session or accepted a plan.

  In v2.1.349 or later with Remote Control on, you see an untitled session listed under the name that claude.ai and the Claude app show, such as `mac-quiet-otter`.

* Generated title: if you don't name a session, Claude Code generates a session title for it. The title is a short summary of your first prompt, written by a background request to the small/fast model, normally a Haiku-class model. A `claude -p` run you start directly from a shell or script doesn't get one.

  If you set [`CLAUDE_CODE_DISABLE_TERMINAL_TITLE`](/docs/en/env-vars#variables) to `1`, terminal and Agent SDK sessions don't get this title.

  Accepting a plan replaces the generated title with a title based on the plan. You can pass either title to `claude --resume` or `/resume`, and Claude Code resolves it the same way as a name you set.

## Use the session picker

Run `/resume` inside a session, or `claude --resume` with no arguments, to open the interactive session picker. Use these keyboard shortcuts to navigate, search, and widen the list:

| Shortcut | Action |
| :- | :- |
| `↑` / `↓` or `k` / `j` | Navigate between sessions |
| `Enter` | Resume the highlighted session |
| `Space` | Preview the session content. `Ctrl+V` also works on terminals that don't capture it as paste |
| `Ctrl+R` | Rename the highlighted session |
| `/` or any printable character other than `Space`, `j`, or `k` | Enter search mode and filter sessions. Paste a GitHub, GitHub Enterprise, GitLab, or Bitbucket pull or merge request URL to find the session that created it |
| `Ctrl+A` | Show sessions from all projects on this machine. Press again to return to the current repository |
| `Ctrl+W` | Show sessions from all worktrees of the current repository. Press again to return to the current worktree. Only shown in multi-worktree repositories |
| `Ctrl+B` | Filter to sessions from the current git branch. Press again to show all branches |
| `Ctrl+E` | [Archive or unarchive](#archive-a-session) the highlighted session, if the keyboard hints show `ctrl+e` |
| `Ctrl+S` | Show or hide [archived sessions](#archive-a-session), if the keyboard hints show `ctrl+s` |
| `Esc` | Exit the session picker or search mode |

Each session's row is labeled with the first of these that exists: the name you set, the AI-generated session title, a conversation summary, or one of your prompts.

Sessions created with `/branch` or `--fork-session` get their own session IDs and appear as separate rows.

### Archive a session

You can archive a session to hide it from the [session picker](#use-the-session-picker) if you see `ctrl+e` in the picker's keyboard hints:

* **Archive a session**: highlight it and press `Ctrl+E`.
* **Bring a session back**: press `Ctrl+S` to show archived sessions, then highlight the session and press `Ctrl+E`.

With [feature-flag fetching](/docs/en/env-vars#features-that-need-feature-flag-fetching) on, `claude --continue` skips a session you archive from the picker until you bring it back or send it a message. Claude Code still deletes the archived session's transcript under the [retention sweep rules](/docs/en/claude-directory#cleaned-up-automatically).

## Branch a session

Branching creates a copy of the conversation so far and switches you into it, leaving the original intact. Use it to try a different approach without losing the path you were on.

From inside a session, run `/branch` with an optional name:

```text theme={null}
/branch try-streaming-approach
```

If you omit the name, Claude Code names the new branch after the first prompt in the conversation.

From the command line, combine `--continue` or `--resume` with `--fork-session`:

```bash theme={null}
claude --continue --fork-session
```

The `/branch` confirmation prints two session IDs: the new branch you are now in and the original. The original is unchanged on disk and remains in the session picker; return to it with `/resume <original-name>` or by passing its ID to `/resume`.

`/branch` copies the transcript and switches the running Claude Code process to write to the copy, whereas `--fork-session` starts a new process. That distinction determines what the branch inherits:

| State | After `/branch` |
| :- | :- |
| Conversation history | Copied into the branch up to the point you ran `/branch` |
| "Allow for this session" permission grants | Carried over; the branch runs in the same process, so your existing grants still apply. If you fork into a separate process with `--fork-session`, the new process starts without them and you re-approve there |
| In-flight [background subagents](/docs/en/sub-agents#run-subagents-in-foreground-or-background) and [background Bash commands](/docs/en/interactive-mode#background-bash-commands) | Keep running. Their output appears in the new branch you switched into, not in the original session |
| [Remote Control](/docs/en/remote-control) connection | Stays connected. A phone or browser connected to the session follows you into the branch and keeps receiving new messages there |

If you resume the same session in two terminals or two `claude -p` runs at the same time, both write to one transcript. When you resume that session later, messages from one of them can be missing. To keep both conversations, add `--fork-session` to each `claude` command. For checkpoint-based rewind within a single session, see [Checkpointing](/docs/en/checkpointing).
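
As a minimal sketch, two parallel `-p` runs that each fork might look like this. The function name and the output file names are hypothetical.

```bash theme={null}
# Hypothetical helper: send two prompts from the same starting point.
# Arguments: session ID, first prompt, second prompt.
ask_in_parallel() {
  # --fork-session gives each run its own session ID and transcript.
  claude -p --resume "$1" --fork-session "$2" > fork-a.txt &
  claude -p --resume "$1" --fork-session "$3" > fork-b.txt &
  # Block until both background jobs finish.
  wait
}
```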

## Manage context within a session

These commands control what's in the context window without leaving the session:

* **`/clear`**: start fresh with an empty context. Claude Code saves the previous session; resume it with `/resume`, or, in the same Claude Code process, from [the rewind menu's previous-session entry](/docs/en/checkpointing#rewind-past-a-cleared-conversation). With no argument, the new session keeps a name you set with `--name` or `/rename`, but not an AI-generated session title. To name the session you're leaving instead, pass the name, as in `/clear release-prep`; the new session then starts unnamed
* **`/compact [instructions]`**: replace history with a summary, optionally focused on what you specify
* **`/context`**: show what is currently consuming context

For how compaction interacts with CLAUDE.md, skills, and rules, see the [context window guide](/docs/en/context-window#what-survives-compaction). For strategies on when to clear versus compact, see [Best practices](/docs/en/best-practices#keep-cost-and-context-down).

## Export and locate session data

Run `/export` to open a menu that lets you copy the current conversation to your clipboard or save it as a plain-text file. Pass a filename to skip the menu and write directly to that file. In v2.1.327 or later, the file must not already exist.

### Access conversations from scripts

`/export` produces a rendered transcript for a person to read. The interfaces below produce structured data for a script to parse: a JSON result from a run, the path to a session's transcript file, or a live stream of events. Pick by what triggers the script:

* **Run Claude once and capture the result**: invoke `claude -p` with [`--output-format json` or `stream-json`](/docs/en/headless#get-structured-output) to capture the result, session ID, usage, and cost of a non-interactive run as structured JSON.
* **Ask an existing session a question**: pass a session ID to [`claude -p --resume`](/docs/en/headless#continue-conversations) to send a follow-up prompt, such as a summary request, and capture the structured response.
* **React to session events**: read the `transcript_path` field that [hooks](/docs/en/hooks#common-input-fields) and [status line commands](/docs/en/statusline#available-data) receive as input. A `SessionEnd` hook can archive the transcript when a session ends.
* **Embed Claude in a TypeScript or Python app**: use the [Agent SDK](/docs/en/agent-sdk/overview) to receive each message programmatically.

The example below uses the second interface. It sends a follow-up prompt to an existing session and reads the answer with `jq`:

```bash theme={null}
claude -p --resume <session-id> --output-format json "summarize what we changed" | jq -r '.result'
```
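
For the third interface, a `SessionEnd` hook might archive the transcript as sketched here. It assumes the hook's JSON input arrives on stdin and that `jq` is installed; `archive_transcript`, `ARCHIVE_DIR`, and the default destination are hypothetical.

```bash theme={null}
# Hypothetical hook body: copy the session's transcript to an archive directory.
archive_transcript() {
  dest="${ARCHIVE_DIR:-$HOME/claude-archive}"
  # Read transcript_path from the JSON on stdin.
  src=$(jq -r '.transcript_path')
  # Do nothing if no transcript was written.
  [ -f "$src" ] || return 0
  mkdir -p "$dest" && cp "$src" "$dest/"
}
```

Put the function in a script whose last line calls `archive_transcript`, then register that script as the hook's command. It copies the file without parsing it, so changes to the entry format don't affect it.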

### Where transcripts are stored

By default, Claude Code stores transcripts as JSONL at `~/.claude/projects/<project>/<session-id>.jsonl`, where `<project>` is your working directory path with non-alphanumeric characters replaced by `-`. For a working directory whose converted name exceeds 200 characters, Claude Code truncates the name to 200 characters and appends a hash of the full path, so the directory name stays within filesystem limits.
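
The conversion can be approximated in a few lines. This sketch assumes an ASCII path and gives up on names over 200 characters, since it doesn't reproduce the hash; `project_dir_name` and the sample path are hypothetical.

```bash theme={null}
# Hypothetical helper: approximate the <project> name for a directory path.
# Assumption: the path contains only ASCII characters.
project_dir_name() {
  converted=$(printf '%s' "$1" | LC_ALL=C sed 's/[^A-Za-z0-9]/-/g')
  if [ "${#converted}" -gt 200 ]; then
    echo "name exceeds 200 characters; hashed names aren't handled" >&2
    return 1
  fi
  printf '%s\n' "$converted"
}

project_dir_name /home/ana/my_app   # prints -home-ana-my-app
```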

Each line is a JSON object: a message, a tool use or result, a record of a request Claude Code sent the model, or a metadata entry. The entry format is internal to Claude Code and changes between versions, so scripts that parse these files directly can break on any release. To build on session data, use `/export` or the [script interfaces](#access-conversations-from-scripts) instead.

The location, retention, and write behavior are configurable:

| To | Set | Where |
| :- | :- | :- |
| Move storage off `~/.claude` | [`CLAUDE_CONFIG_DIR`](/docs/en/env-vars) | Environment variable |
| [Name the `<project>` directory yourself](#name-the-project-directory-yourself) | [`CLAUDE_CODE_PROJECT_DIR_NAME`](/docs/en/env-vars) | Environment variable |
| Change the 30-day retention | [`cleanupPeriodDays`](/docs/en/settings-reference#cleanupperioddays) | `settings.json` |
| Set an age limit for [transcripts from Claude Desktop's Code tab](/docs/en/claude-directory#code-tab-transcript-retention) | [`desktopSessionCleanupPeriodDays`](/docs/en/settings-reference#desktopsessioncleanupperioddays) | User or managed settings |
| Limit how large a `-p` or Agent SDK session's transcript file grows | [`CLAUDE_CODE_TRANSCRIPT_LOCAL_GC`](/docs/en/env-vars) | Environment variable |
| Suppress transcript writes in interactive, `-p`, and Agent SDK sessions | [`CLAUDE_CODE_SKIP_PROMPT_HISTORY`](/docs/en/env-vars) | Environment variable |
| Suppress transcript writes for one non-interactive run | [`--no-session-persistence`](/docs/en/cli-reference) | CLI flag with `claude -p` |
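
The last two rows differ in scope, as this minimal sketch shows. The function names are hypothetical, and `1` is assumed to be the value that turns the variable on.

```bash theme={null}
# Hypothetical helper: one non-interactive run with no transcript written.
ask_once() {
  claude -p --no-session-persistence "$1"
}

# Hypothetical helper: an interactive or -p session with no transcript written.
# Assumption: setting the variable to 1 enables it.
claude_unsaved() {
  CLAUDE_CODE_SKIP_PROMPT_HISTORY=1 claude "$@"
}
```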

### Delete session data

Transcripts age out under the [retention sweep rules](/docs/en/claude-directory#cleaned-up-automatically). To delete a project's transcripts and related state sooner, run [`claude purge`](/docs/en/claude-directory#clear-local-data). If you delete a [background session](/docs/en/agent-view) with [`claude rm <id>`](/docs/en/agent-view#what-deleting-a-session-removes), its transcript stays on disk and remains available through `claude --resume`.

### Name the project directory yourself

By default, Claude Code derives the `<project>` name from the whole working directory path. To choose the name yourself, set `CLAUDE_CODE_PROJECT_DIR_NAME` alongside `CLAUDE_CONFIG_DIR`. Claude Code then stores that session's transcripts and [auto memory](/docs/en/memory#auto-memory) under your name. This suits a host that embeds Claude Code and gives each session its own config directory. Requires Claude Code v2.1.234 or later.

For example, this launch keeps tenant A's data under `/srv/tenant-a` and names its project directory `work`:

```bash theme={null}
CLAUDE_CONFIG_DIR=/srv/tenant-a CLAUDE_CODE_PROJECT_DIR_NAME=work claude
```

Claude Code writes the session's transcripts to `/srv/tenant-a/projects/work/` and its auto memory to `/srv/tenant-a/projects/work/memory/`, whatever the working directory is.

Three rules apply when you set it:

* **Set `CLAUDE_CONFIG_DIR` too**: the name doesn't vary with the working directory, so under the default `~/.claude` it would merge every project's transcripts and auto memory into one directory. Claude Code ignores `CLAUDE_CODE_PROJECT_DIR_NAME` when `CLAUDE_CONFIG_DIR` is unset.
* **Use 1-64 letters, digits, hyphens, or underscores**: don't use a Windows device name such as `con`. Claude Code ignores any other value and uses the derived name.
* **Set it in the shell environment that starts `claude`**: Claude Code reads it once at startup from that environment, so an `env` block in a settings file can't set it.

Set the same `CLAUDE_CODE_PROJECT_DIR_NAME` value each time you start Claude Code with that `CLAUDE_CONFIG_DIR`. If you omit it, Claude Code reads and writes the directory with the derived name again. To list the interactive sessions stored under the name you chose, press `Ctrl+A` in the [session picker](#use-the-session-picker). To resume a session stored under either name, run [`claude --resume <session-id>`](#resume-a-session).
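
Because Claude Code falls back to the derived name when the value is invalid, a host might check the name before launching. In this sketch both function names are hypothetical, and the device-name list is the common Windows set, which may not match the list Claude Code checks.

```bash theme={null}
# Hypothetical check: 1-64 letters, digits, hyphens, or underscores.
valid_project_dir_name() {
  [ "${#1}" -ge 1 ] && [ "${#1}" -le 64 ] || return 1
  case "$1" in *[!A-Za-z0-9_-]*) return 1 ;; esac
  # This helper refuses Windows device names in any letter case.
  lower=$(printf '%s' "$1" | tr 'A-Z' 'a-z')
  case "$lower" in con|prn|aux|nul|com[1-9]|lpt[1-9]) return 1 ;; esac
}

# Hypothetical launcher: always set both variables together.
# Arguments: config directory, project directory name, then any claude arguments.
launch_tenant() {
  config_dir="$1"
  name="$2"
  shift 2
  if ! valid_project_dir_name "$name"; then
    echo "invalid project directory name: $name" >&2
    return 1
  fi
  CLAUDE_CONFIG_DIR="$config_dir" CLAUDE_CODE_PROJECT_DIR_NAME="$name" claude "$@"
}

# Usage:
#   launch_tenant /srv/tenant-a work --continue
```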

## See also

These pages cover related session and parallelism mechanics:

* [Worktrees](/docs/en/worktrees): run isolated parallel sessions on separate branches
* [Checkpointing](/docs/en/checkpointing): rewind code and conversation to an earlier point
* [Context window](/docs/en/context-window): what fills context and what survives compaction
* [Non-interactive mode](/docs/en/headless): session behavior under `claude -p`