# Share a cloud or Remote Control session
Source: https://code.claude.com/docs/en/share-sessions

Check what recipients of a shared Claude Code session can read, choose who can open the link, and stop sharing.

You can share a [cloud session](/docs/en/claude-code-on-the-web) or a [Remote Control](/docs/en/remote-control) session with a link so that other people can read the conversation.

> [!NOTE]
>
> To share a claude.ai chat, see [Share and unshare chats](https://support.claude.com/en/articles/10593882-share-and-unshare-chats).

## What recipients see

When you share a cloud or Remote Control session, recipients see the conversation so far, including Claude's tool calls and their results. That content can include:

* **Messages**: your prompts, images you added, the names of files you attached, and Claude's replies and thinking
* **Code and commands**: file contents that Claude read, wrote, or edited, and commands that you or Claude ran, with their output
* **Credentials**: keys or tokens that appear in a message, a file, or command output
* **Other repositories**: results of Claude's GitHub searches, which can include private repositories that recipients can't open
* **Connector results**: what a [connector](/docs/en/mcp#use-mcp-servers-from-claude-ai) returned, such as emails, documents, and Slack messages
* **Web content**: pages that Claude read and screenshots it took
* **Your setup**: names of connectors Claude used, and names and descriptions of any connectors, [skills](/docs/en/skills), and [plugins](/docs/en/plugins/overview) it looked up

Your display name appears on the shared session. On a Max, Ultra, or Pro plan, you can [hide it](#share-from-a-max-or-pro-account).

Recipients also see messages added to the session after you share it, until you [stop sharing](#stop-sharing-a-session).

### What recipients see in a Remote Control session

When you share a Remote Control session, recipients can also see:

* The contents of files Claude read on your computer during the session, including files outside the folder you started the session in
* Text and screenshots of pages Claude opened during the session through the [Claude in Chrome extension](/docs/en/chrome), including sites where you're signed in
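
Files outside the starting folder are easy to overlook. The following minimal sketch flags them, assuming you've noted by hand the paths Claude read during the session. The `outside_folder` helper and the sample paths are hypothetical, not part of Claude Code, and the sketch assumes relative paths are relative to the starting folder. It requires Python 3.9 or later.

```python
import os.path
from pathlib import PurePath


def outside_folder(start_folder: str, paths: list[str]) -> list[str]:
    """Hypothetical helper: return the paths that aren't inside start_folder."""
    root = PurePath(os.path.normpath(start_folder))
    flagged = []
    for path in paths:
        # Assumption: a relative path is relative to the starting folder.
        # os.path.join keeps an absolute path as is; normpath collapses "..".
        full = PurePath(os.path.normpath(os.path.join(start_folder, path)))
        if not full.is_relative_to(root):
            flagged.append(path)
    return flagged


# Hypothetical POSIX paths noted while reading the session.
read_paths = ["src/main.py", "../notes.txt", "/home/dev/.ssh/config"]
print(outside_folder("/home/dev/app", read_paths))
# ['../notes.txt', '/home/dev/.ssh/config']
```

The check compares path text only, so it doesn't follow symlinks or expand `~`.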

## Share a session

[Check the session](#check-a-session-before-you-share) first. Then select **Share** at the top of the session, choose **Team** or **Public**, whichever your plan offers, select **Copy link**, and send the link.

### Check a session before you share

To catch sensitive content before you share, check your session in the [**Verbose** view](/docs/en/desktop#switch-view-modes). Recipients can read tool inputs and results, including those behind [connector](/docs/en/mcp#use-mcp-servers-from-claude-ai) widgets and [artifact](/docs/en/artifacts) cards.

To check a session on claude.ai or in Claude Desktop, switch to **Verbose**, which expands tool calls, and read the session:

1. Open the **⋯** menu after the session title.
2. Select **View options** or **Transcript view**. If you don't see either, select **More** first.
3. Select **Verbose**.
4. Read the conversation, including its tool calls, and look for the content listed in [What recipients see](#what-recipients-see).
5. If Claude used [subagents](/docs/en/sub-agents), open each subagent's row in the conversation to read its work.

> [!WARNING]
>
> If **Verbose** still shows only a card, such as the findings list from [`/code-review`](/docs/en/code-review-local), assume recipients can read the tool input and result behind it.

If the session contains something recipients shouldn't see, keep it **Private**.

The server [blocks sharing in some cases](#unshareable-sessions), but a session it lets you share can contain sensitive content.
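
A pattern search can serve as a second pass for credentials after you read the session. The following minimal sketch assumes you copy the text from the **Verbose** view yourself. The `find_suspects` helper and its three regular expressions are illustrative assumptions, not a Claude Code feature or the checks the server runs.

```python
import re

# Assumption: illustrative patterns only. They miss many kinds of credentials.
PATTERNS = {
    "private key header": re.compile(r"-----BEGIN [A-Z ]*PRIVATE KEY-----"),
    "bearer token": re.compile(r"\bBearer\s+[A-Za-z0-9._~+/-]{16,}"),
    "secret assignment": re.compile(
        r"\w*(?:api_?key|secret|token|password)\w*\s*[=:]\s*\S+",
        re.IGNORECASE,
    ),
}


def find_suspects(text: str) -> list[tuple[int, str]]:
    """Hypothetical helper: return (line number, label) for each match."""
    hits = []
    for number, line in enumerate(text.splitlines(), start=1):
        for label, pattern in PATTERNS.items():
            if pattern.search(line):
                # Report the location only, so the secret isn't printed again.
                hits.append((number, label))
    return hits


# Hypothetical text copied from a session.
sample = "Running tests\nexport API_KEY=example-value\nAll tests passed"
print(find_suspects(sample))  # [(2, 'secret assignment')]
```

An empty result doesn't mean the session is safe to share. The search can't see images, screenshots, or the tool input and result behind a card.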

### Share from an Enterprise or Team account

On Enterprise and Team plans, other members of your claude.ai organization may be able to open a session you share:

* **Visibility options**: **Private** and **Team**
* **Repository access**: to open a cloud session you shared, recipients need access to each of its private repositories through their [connected GitHub account](/docs/en/web-quickstart#connect-github). Members without repository access may be able to open a Remote Control session's link.
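
The rules above can be sketched as a small function. This is a reading aid rather than the server's access check: the `may_open_team_link` name, its parameters, and the repository names are hypothetical, and `True` means only that the member may be able to open the link.

```python
def may_open_team_link(
    visibility: str,
    is_cloud: bool,
    in_organization: bool,
    private_repos: set[str],
    readable_repos: set[str],
) -> bool:
    """Hypothetical model of who may open a link on Enterprise and Team plans."""
    if visibility != "Team" or not in_organization:
        return False
    if is_cloud:
        # A cloud session needs access to each of its private repositories.
        return private_repos <= readable_repos
    # Remote Control: assume the link may open without repository access.
    return True


# Hypothetical member who can read only one of the two private repositories.
repos = {"example/api", "example/web"}
readable = {"example/api"}
print(may_open_team_link("Team", True, True, repos, readable))   # False
print(may_open_team_link("Team", False, True, repos, readable))  # True
```

The sketch returns `True` for Remote Control because the safer assumption is that any member can read the session.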

### Share from a Max, Ultra, or Pro account

On Max, Ultra, and Pro plans, anyone who has the link and is signed in to claude.ai may be able to open a session you share:

* **Visibility options**: **Private** and **Public**
* **Repository access**: the **Require repository access to view your shared sessions** toggle is off by default. Turn it on to limit the cloud sessions you share to recipients with access to each session's private repositories. People without repository access may be able to open a Remote Control session's link.

To require repository access, or to hide your name by turning off the **Show your name** toggle, go to [**Settings > Privacy**](https://claude.ai/settings/data-privacy-controls) on claude.ai and click **Manage** next to **Shared Code sessions**.
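
The effect of the repository access toggle on a **Public** link can be sketched as follows. The `may_open_public_link` name, its parameters, and the repository name are hypothetical, and `True` means only that someone who has the link may be able to open it.

```python
def may_open_public_link(
    visibility: str,
    is_cloud: bool,
    signed_in: bool,
    private_repos: set[str],
    readable_repos: set[str],
    require_repo_access: bool = False,  # the toggle is off by default
) -> bool:
    """Hypothetical model of who may open a link on Max, Ultra, and Pro plans."""
    if visibility != "Public" or not signed_in:
        return False
    if is_cloud and require_repo_access:
        # The toggle limits cloud sessions to people who can read the repositories.
        return private_repos <= readable_repos
    # Toggle off, or a Remote Control session: assume the link may open.
    return True


# Hypothetical signed-in recipient with no access to the private repository.
repos = {"example/private-app"}
print(may_open_public_link("Public", True, True, repos, set()))  # True
print(may_open_public_link("Public", True, True, repos, set(), True))  # False
```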

## Stop sharing a session

To stop sharing a session, set its visibility back to **Private**. Do this before you move on from a session or an organization, because the link keeps working after you:

* Archive the session
* Turn off Remote Control or close your terminal
* Leave or are removed from the organization, for a link you shared as **Team**

For what ends a link without you setting it to **Private**, see [Links that stop opening](#links-that-stop-opening).
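
Because archiving a session or closing your terminal doesn't end a link, visibility is the field to check when you clean up. The following minimal sketch assumes you keep your own list of sessions. The `SessionNote` record, the `still_to_unshare` helper, and the titles are hypothetical, not a Claude Code API.

```python
from dataclasses import dataclass


@dataclass(frozen=True)
class SessionNote:
    """Hypothetical record you keep about one session."""

    title: str
    visibility: str  # "Private", "Team", or "Public"
    archived: bool = False
    terminal_closed: bool = False


def still_to_unshare(notes: list[SessionNote]) -> list[str]:
    """Return the titles of sessions to set back to Private."""
    # archived and terminal_closed are ignored: neither one ends the link.
    return [note.title for note in notes if note.visibility != "Private"]


notes = [
    SessionNote("fix login bug", "Team", archived=True),
    SessionNote("local refactor", "Team", terminal_closed=True),
    SessionNote("scratch work", "Private"),
]
print(still_to_unshare(notes))  # ['fix login bug', 'local refactor']
```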

## Troubleshoot sharing

You can't share a session when your organization has turned sharing off or the server refuses that session. A link can also stop opening after you share it.

### Sharing is turned off for your organization

If **Share** is dimmed with "Sharing is disabled by your organization.", ask an [Owner](/docs/en/server-managed-settings#access-control) to turn on **Share cloud sessions** in [**Organization settings > Data and privacy**](https://claude.ai/admin-settings/data-privacy-controls). You need this setting on to share Remote Control sessions too.

Under some compliance configurations, you can't share sessions even with the setting on.

### Sessions you can't share

You can't share some sessions because they may hold content that recipients shouldn't see. If sharing fails with a message such as "This session can't be shared.", trying again doesn't help.

For example, on Enterprise and Team plans, you can't share a cloud session that uses [uploaded code](/docs/en/claude-code-on-the-web#send-local-repositories-without-github), because there's no way to check who's allowed to see that code. To share work on that code, start a new session whose repository is on github.com and wasn't uploaded.
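
The reasons described so far for not being able to share can be sketched as one lookup. The `known_share_blocker` name, its parameters, and the order of its checks are assumptions for illustration. The server can refuse a session for reasons this sketch doesn't cover.

```python
from typing import Optional


def known_share_blocker(
    plan: str,
    is_cloud: bool,
    uploaded_code: bool = False,
    org_sharing_on: bool = True,
    compliance_blocks_sharing: bool = False,
) -> Optional[str]:
    """Hypothetical helper: return a documented blocker, or None if none applies."""
    # Assumption: the order of these checks is illustrative.
    if compliance_blocks_sharing:
        return "compliance configuration blocks sharing"
    if not org_sharing_on:
        # This setting covers Remote Control sessions as well as cloud sessions.
        return "ask an Owner to turn on Share cloud sessions"
    if plan in {"Enterprise", "Team"} and is_cloud and uploaded_code:
        return "start a new session from a repository on github.com"
    return None  # no documented blocker, though the server may still refuse


print(known_share_blocker("Team", is_cloud=True, uploaded_code=True))
# start a new session from a repository on github.com
```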

### Links that stop opening

If recipients can't open a link, check for these causes:

* **Visibility**: the session is **Private**, the recipient isn't signed in to claude.ai, or the link is a **Team** link and the recipient is outside your organization. Check [who can open the link](#share-a-session).
* **Repository access**: the link [requires repository access](#share-a-session), and the recipient's GitHub account can't read the repository. Ask them to [connect an account](/docs/en/web-quickstart#connect-github) that can.
* **Uploaded or non-GitHub code**: the link requires repository access, and the code was [uploaded](/docs/en/claude-code-on-the-web#send-local-repositories-without-github) or is on a Git host such as GitLab or Bitbucket. Share from a session whose repository is on github.com and wasn't uploaded.
* **Invalid link**: the share link may not match the address in your browser, and a **Public** link changes when you stop sharing and share again. Copy the current link from **Share** and send it.
* **Organization setting**: [**Share cloud sessions** is off](#sharing-is-turned-off-for-your-organization) for the organization. Ask an Owner to turn it back on.
* **Upgraded plan**: you shared a **Public** link, then upgraded your plan to Team or Enterprise. The link follows the rules for [Enterprise and Team accounts](#share-from-an-enterprise-or-team-account).
* **Downgraded plan**: you shared a **Public** link, then moved to the Free plan. [Upgrade](https://claude.ai/upgrade) to a Max, Ultra, or Pro plan, and the same link opens with no further step.
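
More than one cause can apply to the same link, so it helps to check all of them. The list above can be sketched as a checklist function, assuming you fill in each fact yourself. `LinkFacts`, its fields, and `likely_causes` are hypothetical names, not a Claude Code API.

```python
from dataclasses import dataclass


@dataclass(frozen=True)
class LinkFacts:
    """Hypothetical facts you gather about one link and one recipient."""

    visibility: str  # the visibility you chose: "Private", "Team", or "Public"
    current_plan: str  # your plan now, such as "Pro", "Team", or "Free"
    signed_in: bool = True
    in_organization: bool = True
    requires_repo_access: bool = False
    can_read_repo: bool = True
    uploaded_or_non_github: bool = False
    link_is_current: bool = True
    org_sharing_on: bool = True


def likely_causes(facts: LinkFacts) -> list[str]:
    """Return the label of every listed cause that matches the facts."""
    public = facts.visibility == "Public"
    upgraded = public and facts.current_plan in {"Team", "Enterprise"}
    # An upgraded Public link follows the Enterprise and Team rules.
    team_rules = facts.visibility == "Team" or upgraded
    checks = {
        "Visibility": facts.visibility == "Private"
        or not facts.signed_in
        or (team_rules and not facts.in_organization),
        "Repository access": facts.requires_repo_access and not facts.can_read_repo,
        "Uploaded or non-GitHub code": facts.requires_repo_access
        and facts.uploaded_or_non_github,
        "Invalid link": not facts.link_is_current,
        "Organization setting": not facts.org_sharing_on,
        "Upgraded plan": upgraded,
        "Downgraded plan": public and facts.current_plan == "Free",
    }
    return [label for label, applies in checks.items() if applies]


# A Public link shared before an upgrade to Team, opened from outside the organization.
print(likely_causes(LinkFacts("Public", "Team", in_organization=False)))
# ['Visibility', 'Upgraded plan']
```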

You can't restore the link in these cases:

* The session was deleted
* The session became [one you can't share](#unshareable-sessions)
* You shared a **Public** link, then [moved your personal account](https://support.claude.com/en/articles/9267400-move-your-personal-claude-account-to-a-team-or-enterprise-organization) into an existing organization
* Anthropic turned off the link, for example after an abuse or copyright review. The session shows as **Private**, and sharing it again fails with "Couldn't share this session. Try again."

## Related resources

* [Use Claude Code in the cloud](/docs/en/claude-code-on-the-web): archive, delete, and move cloud sessions
* [Remote Control](/docs/en/remote-control): continue a local session from another device