# Get a pull request ready with /ship and /steward
Source: https://code.claude.com/docs/en/ship-command

Run `/ship` to open a pull request, get a review, and have Claude work on feedback and failing checks, or `/steward` to skip the review on an open one.

`/ship` is a Claude Code command that opens a pull request for your change if your branch doesn't have one. Claude reviews your change and works on feedback and failing checks to help get it ready to merge.

`/ship` works on GitHub, GitLab, Bitbucket, and Azure DevOps. GitLab calls a pull request a merge request. To start, [set up `/ship`](#set-up-%2Fship-and-%2Fsteward) for a public host or for [your company's own server](#connect-a-self-hosted-server).

After you type `/ship`, your change goes through these steps:

![Diagram of what happens after you type /ship. In your session, Claude Code opens a pull request and reviews it with /code-review. Then the watch starts: Claude pushes fixes to your branch and responds to checks, comments, and conflicts. When the pull request is ready, you merge it.](https://mintcdn.com/claude-code/YB7cfQ3GGHWloF2k/images/ship-flow.svg?fit=max\&auto=format\&n=YB7cfQ3GGHWloF2k\&q=85\&s=821ce37cf6a0fe5206f2e6714c6a866c)

1. **Pull request**: `/ship` can [commit your work, push your branch, and open the pull request](#what-%2Fship-commits-and-pushes) under your name
2. **Review**: Claude reviews your change with [`/code-review`](/docs/en/code-review-local)
3. **Watch**: Claude keeps checking the pull request from your Claude Code session. It works on failing checks, merge conflicts, reviewers' comments, and the findings from its review, and pushes fixes. This ongoing work is called a watch
4. **Merge**: once the pull request is ready, merge it yourself

## When to use /ship and /steward

Use `/ship` when your change is finished, and [`/steward`](#start-a-watch-with-%2Fsteward) to skip the review on an open pull request. Both run in your session, so their work counts toward your plan's usage or API billing.

Claude Code has other features for reviews and fixes:

| You want | Use |
| :- | :- |
| A review alone | [`/code-review`](/docs/en/code-review-local) |
| Fixes as feedback arrives, from a cloud session | [Auto-fix](/docs/en/claude-code-on-the-web#auto-fix-pull-requests) or `/autofix-pr` |
| Agents for whole repositories, billed to an organization | [Claude Ship](/docs/en/claude-ship) |

## Set up /ship and /steward

You run both commands in your local clone. Check these requirements first:

* **Claude Code**: use v2.1.333 or later for GitHub, and v2.1.348 or later for the other hosts. If `/ship` is missing, see [/ship isn't available in your session](/docs/en/ship-command-troubleshooting#%2Fship-isn’t-available-in-your-session)
* **git**: 2.38 or later. On native Windows, a [watch](#what-claude-does-during-a-watch) needs [Git for Windows](/docs/en/setup#install-on-native-windows) and Claude Code v2.1.339 or later
* **Permission mode**: choose [auto mode](/docs/en/permission-modes#eliminate-prompts-with-auto-mode) if you want Claude to work unattended. In [Manual mode and `acceptEdits` mode](/docs/en/permission-modes#available-modes), Claude waits at each prompt. No watch starts in plan mode, in `bypassPermissions` mode, or in a [background session](/docs/en/agent-view)
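
To compare your installed versions with these minimums, you can use a short script. This is a minimal sketch: `version_ge` and `check_tool` are hypothetical helpers, and it assumes that `sort -V` is available and that the first dotted number in each tool's `--version` output is its version.

```shell
# Hypothetical helper: succeeds when version $1 is at least version $2.
# Assumes that `sort -V` (version sort) is available.
version_ge() {
  [ "$(printf '%s\n%s\n' "$1" "$2" | sort -V | head -n 1)" = "$2" ]
}

# Hypothetical helper: reports whether command $1 is at version $2 or later.
check_tool() {
  if ! command -v "$1" >/dev/null 2>&1; then
    echo "$1: not installed"
    return 0
  fi
  # Assumption: the first dotted number in the output is the version.
  have=$("$1" --version | grep -Eo '[0-9]+(\.[0-9]+)+' | head -n 1)
  if version_ge "$have" "$2"; then
    echo "$1 $have: ok"
  else
    echo "$1 $have: needs $2 or later"
  fi
}

check_tool git 2.38
check_tool claude 2.1.333   # use 2.1.348 for hosts other than GitHub
```

A version sort matters here because a plain text comparison would rank 2.9 above 2.38.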

> [!WARNING]
>
> Run a watch only where you trust everyone who can merge to the base branch or push to your branch. Any of them can run programs on your computer with your credentials.

### Get your change ready

`/ship` can commit all your uncommitted changes, new files included, and push your unpushed commits. Before you type it, take these steps:

1. In your shell, run `git status`, then `git stash push -u -- <file>` for each file that you don't want in the pull request. After the watch ends, run `git stash pop` once for each stash to bring the files back. Move commits that aren't ready to another branch.
2. Look inside your files for secrets, because `/ship` checks only file names, such as `.env`. A deny rule such as `Read(./notes.txt)` doesn't keep a file out of the commit.
3. In a public repository, commit your change yourself on a branch other than the default branch, because `/ship` doesn't commit in public repositories.
4. In a GitLab, Bitbucket, or Azure DevOps clone with more than one remote, [push a new branch yourself](#open-a-pull-request-yourself).
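
Steps 1 and 2 can be tried safely in a throwaway repository. In this sketch, meant to run as a script, `app.txt` is a hypothetical file, a plain `git add -A` and `git commit` stand in for the commit that `/ship` makes, and the search pattern is only an assumed starting point that won't catch every secret.

```shell
set -eu

# Throwaway repository with one commit.
cd "$(mktemp -d)"
git init -q -b main
git config user.name "Example Dev"
git config user.email "dev@example.com"
echo "v1" > app.txt
git add app.txt
git commit -q -m "Initial commit"

echo "v2" > app.txt          # hypothetical change that you want to ship
echo "scratch" > notes.txt   # new file that you want to keep out

# Step 1: -u lets the stash include the untracked file.
git stash push -q -u -- notes.txt

# Step 2: search tracked and untracked files (assumed, incomplete pattern).
if git grep --untracked -n -i -E 'api[_-]?key|secret|token|password'; then
  echo "Review these matches before you type /ship"
fi

# Stand-in for the commit that /ship makes.
git add -A
git commit -q -m "Update app"
committed=$(git diff --name-only HEAD~1 HEAD)
echo "Committed: $committed"

# After the watch ends, restore the stashed file.
git stash pop -q
```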

### Sign in to your code host

To let `/ship` open pull requests, sign in to your host once:

> **GitHub**
>
> Install the [GitHub CLI](https://cli.github.com) 2.63 or later and run `gh auth login` in your shell. For GitHub Enterprise, add `--hostname <host>`.

> **gitlab.com, bitbucket.org, or Azure DevOps**
>
> With a Claude API key, a cloud provider such as Amazon Bedrock, a Claude apps gateway, or a HIPAA-ready organization, `/ship` [doesn't push for you](/docs/en/ship-command-troubleshooting#your-session-has-a-limited-watch).
>
> Otherwise, both HTTPS and SSH remotes need a saved sign-in, usually a token:
>
> 1. Type `/ship`. If git already has a sign-in that your host accepts, `/ship` can [commit, push, and open the pull request](#run-%2Fship-on-a-finished-change) now. If you already use the [GitLab CLI](https://gitlab.com/gitlab-org/cli) (`glab`), `/ship` can use that sign-in to open the pull request.
> 2. If `/ship` prints steps to create and save a token, follow them in another terminal. On GitLab, create a personal access token with the `api` scope. Let Claude's review finish, then type the same `/ship` command again.
>
> If you see a sign-in dialog instead, follow its steps.
>
> On bitbucket.org and Azure DevOps, Claude can skip teammates' comments. In a private repository, you can [allow them](#add-a-reviewer-or-a-review-bot).

### Connect a self-hosted server

You can connect your company's own GitLab or Bitbucket Data Center server. Connecting a server doesn't work with [a Claude API key, a cloud provider, a Claude apps gateway, or a HIPAA-ready organization](/docs/en/ship-command-troubleshooting#your-session-has-a-limited-watch). For GitHub Enterprise, [sign in with `gh`](#sign-in-to-your-code-host).

> [!WARNING]
>
> Connect only a server that you trust. `/ship` and `/steward` send [your saved password or token](#where-your-gitlab-bitbucket-or-azure-devops-token-goes) to its web API.
>
> To stop the commands from sending it, change `yes` to `no` under `codeHostReads` in `~/.claude.json`.

To connect your server, follow these steps in the Claude Code CLI:

1. [Get your change ready](#get-your-change-ready), because `/ship` continues to the commit and push.
2. Type `/ship` with the address of the repository's page, as in `/ship https://git.example.com/team/app`.
3. When Claude Code asks about your server, now or after the next step, select **Yes**. The preselected answer skips `/ship`'s own commit and push.
4. If a dialog asks for a token, create one and paste it there. If `/ship` prints steps to create and save a token, follow them in another terminal, then retype the same `/ship` command after Claude's review finishes.

On Azure DevOps Server, Gitea, or GitLab under a subpath, [open the pull request yourself](#open-a-pull-request-yourself). A watch there can resolve conflicts and push, but can't see checks or comments.

### What differs by code host

This table shows where hosts differ:

| Topic | GitHub | GitLab, Bitbucket, and Azure DevOps |
| :- | :- | :- |
| Who gets the commit, push, and replies | Everyone who has `/ship` | Not available with a Claude API key or in a [HIPAA-ready organization](/docs/en/hipaa-setup). Not yet available through a [Claude apps gateway](/docs/en/claude-apps-gateway) or a [cloud provider](/docs/en/third-party-integrations) such as Amazon Bedrock. Those sessions can get a review and a [limited watch](/docs/en/ship-command-troubleshooting#your-session-has-a-limited-watch) |
| Whose comments Claude works on, besides yours | People with write access, and Claude's bot on github.com | GitLab: people with the Developer role or higher. Bitbucket: default reviewers, and on Data Center, people who can push. Azure DevOps: people whom a branch policy names individually as required reviewers |
| Failed checks | Claude reads GitHub Actions logs and re-runs failed jobs | Claude reads logs only from GitLab CI/CD, Bitbucket Pipelines, and Azure Pipelines. It can re-run some GitLab jobs and Azure builds |
| A pull request from a fork | Add [a remote for the parent repository](/docs/en/ship-command-troubleshooting#github-enterprise-and-forks). If you can't push there, a watch runs only until another person comments or reviews | Claude can't see its checks or comments. Name the base, as in `/ship upstream/main` |
| Another base branch | Open the pull request yourself | Name it each time, as in `/ship origin/develop` |
| An ask rule on `git push`, or a managed hook on shell commands | In a terminal, `/ship` still commits and pushes | In a terminal, `/ship` leaves the commit and push to you |
| With the [sandbox](/docs/en/sandboxing) on | In a terminal, use an HTTPS remote | In a terminal, use auto mode and an HTTPS remote. An admin's [locked domain list](/docs/en/settings-reference#sandbox-network-allowmanageddomainsonly) can stop the push |
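
Two rows in this table involve your git remotes: the HTTPS remote for the sandbox, and the parent remote for a fork. This sketch shows both changes in a throwaway repository. The addresses under `git.example.com` are hypothetical, so copy the real HTTPS address from your host.

```shell
set -eu

# Throwaway repository whose origin is a hypothetical fork over SSH.
cd "$(mktemp -d)"
git init -q -b main
git remote add origin git@git.example.com:me/app.git

# For the sandbox: point origin at the repository's HTTPS address.
git remote set-url origin https://git.example.com/me/app.git

# For a fork: add a remote for the hypothetical parent repository.
git remote add upstream https://git.example.com/team/app.git

git remote -v
```

Both commands change git's settings, so run them before you start a watch.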

## Run /ship or /steward

In a terminal, open Claude Code in your clone, then type `/ship` or `/steward` at the prompt.

### Run /ship on a finished change

If you made the change with Claude, use that same session, because Claude writes the commit message from the session's conversation. Anyone who can see the pull request can read that message.

> [!NOTE]
>
> After you press Enter, `/ship` can [commit your work, push your branch, and open the pull request](#what-%2Fship-commits-and-pushes) under your name. Before the commit, and again before the push, a line that ends `(esc to cancel)` says what's about to happen. To cancel, press `Esc` within a few seconds, before `/ship` continues automatically.

If you cancel before the push, any commit that `/ship` already made stays on your branch. To undo it and keep your files, run `git reset HEAD~1` in your shell.
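
To see what that reset does before you use it on real work, try it in a throwaway repository. In this sketch, the file names are hypothetical and an ordinary commit stands in for the one that `/ship` made.

```shell
set -eu

cd "$(mktemp -d)"
git init -q -b main
git config user.name "Example Dev"
git config user.email "dev@example.com"
echo "v1" > app.txt
git add app.txt
git commit -q -m "Initial commit"

# Stand-in for the commit that /ship made: one edit and one new file.
echo "v2" > app.txt
echo "new" > new.txt
git add -A
git commit -q -m "Update app"

# Remove the last commit, and leave the files in your folder as they are.
git reset -q HEAD~1

git status --short   # app.txt shows as modified, new.txt as untracked
```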

### What /ship commits and pushes

Before the review, `/ship` can commit your changes, push the branch, and open the pull request. On the default branch, it makes a new branch and switches your checkout to that branch.

`/ship` behaves differently in these cases:

* **Someone else's pull request is open for the branch**: `/ship` itself doesn't commit or push your work
* **An uncommitted file's name suggests a secret, such as `.env`**: in a repository that isn't public, `/ship` doesn't commit or push anything itself
* **Your own pull request is already open for the branch**: `/ship` can commit and push onto it. [In some cases](/docs/en/ship-command-troubleshooting#your-pull-request-is-already-open), it doesn't commit your changes. On bitbucket.org, turn off auto-merge first, because that push could merge before the review
* **The repository is public**: `/ship` doesn't commit your changes. In a terminal, it pushes the commits on a branch other than the default branch and opens a pull request, if none is open

If a watch follows, your unpushed commits [can go up with Claude's next push](#keep-working-while-a-watch-runs). For other cases, see [/ship committed or pushed nothing](/docs/en/ship-command-troubleshooting#%2Fship-committed-or-pushed-nothing).
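
To find out which commits could go up with that push, compare your branch with its upstream. This sketch builds a local stand-in for the remote; the branch name `my-change` is hypothetical, and the comparison assumes that your branch has an upstream.

```shell
set -eu

# A bare repository stands in for the code host.
root=$(mktemp -d)
git init -q --bare -b main "$root/remote.git"
git init -q -b main "$root/app"
cd "$root/app"
git config user.name "Example Dev"
git config user.email "dev@example.com"
git remote add origin "$root/remote.git"

# Hypothetical branch with one pushed commit and one local commit.
git switch -q -c my-change
git commit -q --allow-empty -m "Pushed work"
git push -q -u origin my-change
git commit -q --allow-empty -m "Local experiment"

# Commits that are on your branch but not on its upstream.
git log --oneline '@{upstream}..HEAD'
unpushed=$(git rev-list --count '@{upstream}..HEAD')
echo "Unpushed commits: $unpushed"
```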

### Open a pull request yourself

For a draft, a fork, or your repository's pull request template, or where `/ship` doesn't push for you, follow these steps:

1. Commit your work on a branch other than the default branch, and run `git push -u origin <branch>` in your shell.
2. Open the pull request on your host.
3. Type `/ship` at the Claude Code prompt, or `/steward` if Claude has already reviewed the change.
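
The shell part of these steps can look like this sketch. A local bare repository stands in for your host, and the branch `my-change` and the file `feature.txt` are hypothetical.

```shell
set -eu

# Setup: a stand-in remote and a clone with the default branch pushed.
root=$(mktemp -d)
git init -q --bare -b main "$root/remote.git"
git init -q -b main "$root/app"
cd "$root/app"
git config user.name "Example Dev"
git config user.email "dev@example.com"
git remote add origin "$root/remote.git"
git commit -q --allow-empty -m "Initial commit"
git push -q origin main

# Step 1: commit on a hypothetical branch other than the default branch.
git switch -q -c my-change
echo "feature" > feature.txt
git add feature.txt
git commit -q -m "Add feature"

# -u records origin/my-change as the branch's upstream.
git push -q -u origin my-change
git rev-parse --abbrev-ref '@{upstream}'
```

For step 2 on GitHub, `gh pr create --draft` is one way to open a draft pull request from the shell.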

### Start a watch with /steward

To skip the review and start a watch, check out the branch of your own open pull request and type `/steward` at the Claude Code prompt. Before you leave a watch alone, see [Decide where to run a watch](#decide-where-to-run-a-watch).

`/steward` is separate from [PR Steward](/docs/en/pr-steward), the agent that an organization sets up. If your pull request has a PR Steward label, [take over from PR Steward](/docs/en/ship-command-troubleshooting#your-pull-request-or-branch-isn’t-ready-for-a-watch) before you start a watch.

### Run /ship in VS Code or the Desktop app

In the [VS Code extension](/docs/en/vs-code) and the Desktop app's [Code tab](/docs/en/desktop), `/ship` can show a card that waits for your answer before the commit and the push:

* **Allow**: `/ship` [commits, pushes, and opens the pull request](#what-%2Fship-commits-and-pushes), then Claude reviews your change
* **Deny**: `/ship` ends with no review. A watch that's already running continues
* **Allow, and don't ask again**: VS Code can show this option. `/ship` continues as with **Allow**, and saves a `Ship` allow rule for the repository in your [user settings](/docs/en/settings#settings-files-and-who-they-affect). Requires Claude Code v2.1.347 or later

To be asked again, remove the `Ship` rule in [`/permissions`](/docs/en/permissions#manage-permissions).

In VS Code and the Desktop app, `/ship` skips the card and its own commit and push [in some cases](/docs/en/ship-command-troubleshooting#%2Fship-committed-or-pushed-nothing), such as when the repository is public or sandboxing is on.

## What Claude does during a watch

A watch is Claude's ongoing work on your pull request, which starts after `/ship`'s review or when you type `/steward`. Claude uses your sign-ins, so its work appears under your name.

In auto mode, Claude can take these actions without asking:

* Work on the review findings that it judges to be problems
* Post one comment that sums up its review
* Push commits to your branch
* Merge the base branch into yours, for example to resolve conflicts
* Work on failing checks, and [on most hosts](#what-differs-by-code-host) re-run failed ones
* Answer review comments, resolve threads, and on GitHub re-request reviews

When checks pass and comments are answered, Claude can say so in the session. Merge the pull request yourself. Whether it can be merged depends on your permissions and your repository's branch rules.

### Add a reviewer or a review bot

Claude works on comments from you and [from some reviewers by default](#what-differs-by-code-host). You can add others that you [trust](#whose-comments-to-trust):

* **A review bot**: type `/steward +` and the bot's [name](/docs/en/ship-command-troubleshooting#claude-skips-a-review-bot’s-comments), as in `/steward +my-lint-bot`
* **A reviewer in a private bitbucket.org or Azure DevOps repository**: Claude can skip their comments until you allow them. Add them as a reviewer. After they comment, type `/steward` and answer yes to `Let Claude act on this reviewer's comments`. You can change your answer under `codeHostReviewers` in `~/.claude.json`

### Keep working while a watch runs

While a watch runs, keep the session open, the computer awake, and your pull request's branch checked out. Claude edits files in the same checkout as you.

* **To start your next change**: work in another folder, such as a second clone of the repository, and open another Claude Code session there
* **To push your own commits**: name the remote and branch, as in `git push origin <branch>`. If you change git's settings, for example with `git push -u` or `git branch -u`, the watch ends
* **Commits that you haven't pushed**: they can go up with Claude's next push
* **Your uncommitted work**: Claude can edit a file that you're working on, and can commit it. When Claude acts without a message from you, Claude Code refuses these commands from Claude: `git stash`, `git reset`, `git checkout`, `git add -A`, and `git commit -a`
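
The first two items can be sketched with a local stand-in for the remote. The folder and branch names are hypothetical. The checksum of `.git/config` only illustrates that a plain push leaves the repository's settings alone; it isn't a description of how Claude Code detects a change.

```shell
set -eu

# Setup, done before the watch starts.
root=$(mktemp -d)
git init -q --bare -b main "$root/remote.git"
git init -q -b main "$root/app"
cd "$root/app"
git config user.name "Example Dev"
git config user.email "dev@example.com"
git remote add origin "$root/remote.git"
git commit -q --allow-empty -m "Initial commit"
git push -q origin main
git switch -q -c my-change          # hypothetical pull request branch
git push -q -u origin my-change

# During the watch: push with the remote and branch named, without -u.
before=$(cksum < .git/config)
git commit -q --allow-empty -m "Follow-up fix"
git push -q origin my-change
after=$(cksum < .git/config)
if [ "$before" = "$after" ]; then
  echo ".git/config is unchanged"
fi

# Start the next change in a second clone, so this checkout keeps its branch.
git clone -q "$root/remote.git" "$root/app-next"
git -C "$root/app-next" switch -q -c next-change
```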

### Ask Claude to check with you first

To see `/ship`'s review findings or a reviewer's comment before Claude acts on them, send a message like this one while the review is running:

```text
From now on, don't push code changes or reply to reviewers without asking me first. Show me the review findings and wait.
```

That message is a request to Claude, and Claude Code doesn't enforce it.

### Save instructions for watches in a repository

To tell Claude which checks matter and how to run the tests, save instructions at `.claude/skills/steward/SKILL.md` in the repository's top folder. [PR Steward reads the same file](/docs/en/pr-steward-pull-requests#save-pr-steward-instructions-for-everyone-in-a-repository), and that section has an example.

Claude can skip a line in that file that installs or downloads something. The file doesn't change [what Claude Code blocks during a watch](#what-claude-code-blocks-during-a-watch). If you add or edit the file yourself while a watch runs, the watch ends.
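
As a rough starting point, this sketch creates the file in a temporary folder. The front matter fields follow the PR Steward setup example, and the check names and `make test` command are hypothetical. Compare it with the PR Steward example before you use it.

```shell
set -eu

# In a real repository, change to its top folder instead, before a watch starts.
cd "$(mktemp -d)"
mkdir -p .claude/skills/steward

# The instructions are hypothetical.
cat > .claude/skills/steward/SKILL.md <<'EOF'
---
name: steward
description: Instructions for pull request watches in this repository
user-invocable: false
disable-model-invocation: true
---

* The checks that matter are `unit-tests` and `lint`.
* Run the tests with `make test` before each push.
EOF

cat .claude/skills/steward/SKILL.md
```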

## Check, stop, or restart a watch

A [watch](#what-claude-does-during-a-watch) runs in your session, so you check it and stop it at the Claude Code prompt.

### Check whether a watch is running

In a terminal, type `/tasks` at the Claude Code prompt. Once the review is done and while Claude is idle, a running watch appears in the list as a scheduled task whose name starts with `/steward --tend`.

### What ends a watch

After a watch ends, look for a line that starts `Stopped watching`. [A watch stopped](/docs/en/ship-command-troubleshooting#a-watch-stopped) lists reasons that this line can give.

The watch ends in cases such as these:

| Where | What ends the watch |
| :- | :- |
| On the pull request | It's merged or closed, [PR Steward](/docs/en/pr-steward) labels it, or seven days pass. A watch that can't see checks or comments can continue after you close the pull request |
| At the keyboard | In a terminal, you press `Esc` or `Ctrl+C` at the prompt or while Claude is working. One press can end the watch, with no confirmation. Stopping Claude in the Desktop app can end it too |
| In your checkout | You check out another branch, or change git's settings |
| In the session | The session ends, you start another watch or a `/loop` with a task, you run `/clear`, `/resume`, or `/branch`, or the session is in plan mode when Claude next checks the pull request |
| After a failure | An error, a declined prompt, or a usage limit can end it early |

### Stop or restart a watch

To end a watch, type `/ship stop` at the Claude Code prompt in the session that runs it. If Claude is working when you type it, the watch ends when the current turn does, so what Claude pushes or posts in that turn still reaches the pull request. To stop the turn as well, press `Esc`.

To start a watch again, type [`/steward`](#start-a-watch-with-%2Fsteward), and repeat any base branch or bot that you named before.

## Decide where to run a watch

During a [watch](#what-claude-does-during-a-watch), Claude works with your sign-ins.

### What Claude Code blocks during a watch

When Claude acts without a message from you, Claude Code blocks Claude's direct `gh` and `git` commands that merge the pull request, approve it, turn on auto-merge, or force-push.

At those times, Claude Code also limits Claude's `gh` and `git` commands to a short list, and refuses tools that the watch doesn't need, such as connectors, `WebFetch`, and `WebSearch`. To see these limits, type `/ship terms` while the watch runs.

> [!WARNING]
>
> The watch uses your code host sign-ins, so it could still merge a pull request that your repository's branch rules let you merge without another person's approval. See [When a watch can lead to a merge](#when-a-watch-can-lead-to-a-merge). A setting in your session, such as a permission rule or a hook, can [let commands past the limits](/docs/en/ship-command-troubleshooting#messages-during-a-watch).

### Code that a watch runs on your computer

Code from each of these sources can run on your computer during a watch, with your credentials:

| Source | What happens |
| :- | :- |
| The base branch | Claude can merge the base branch into yours, including scripts that run by themselves |
| Other people's pushes to your branch | Claude is instructed to merge them in |
| Programs from your branch, such as your tests | Claude runs them. They can merge or force-push with your credentials. Claude Code checks only the command that starts them, under the session's permission mode |
| Your Claude Code hooks | They run without asking, and may run a file that Claude has edited |
| [`.claude/skills/steward/SKILL.md`](/docs/en/pr-steward-pull-requests#save-pr-steward-instructions-for-everyone-in-a-repository) | Claude follows it if your checkout has one. Anyone who can merge to the repository can write that file |

If Claude Code sees that a merge of the base branch or of other people's pushes would change Claude Code's settings, `.mcp.json`, or git's config files, Claude leaves that merge to you.
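
Before you run such a merge yourself, you can list the files that changed on the base branch since your branch left it. This sketch uses a throwaway repository with hypothetical file and branch names, and its path filter is an assumption, not the check that Claude Code runs.

```shell
set -eu

cd "$(mktemp -d)"
git init -q -b main
git config user.name "Example Dev"
git config user.email "dev@example.com"
git commit -q --allow-empty -m "Initial commit"
git switch -q -c my-change          # hypothetical pull request branch
git commit -q --allow-empty -m "My work"

# Someone else merges a script and an MCP config to the base branch.
git switch -q main
mkdir scripts
echo "echo setup" > scripts/setup.sh
echo "{}" > .mcp.json
git add -A
git commit -q -m "Add setup script and MCP config"
git switch -q my-change

# Three dots: changes on main since the point where the branches split.
incoming=$(git diff --name-only HEAD...main)
printf '%s\n' "$incoming"

# Assumed filter for paths worth reading closely before you merge.
sensitive=$(printf '%s\n' "$incoming" | grep -E '^(\.claude/|\.mcp\.json$)' || true)
echo "Read first: $sensitive"
```

In a real clone, run `git fetch` first and compare with the remote branch, such as `origin/main`.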

### Whose comments to trust

Comments can lead Claude to run commands and push, so add only reviewers and bots that you trust. Filtering by author isn't a security boundary. On Bitbucket and Azure DevOps, Claude can act on comments from default and required reviewers even when they don't have push access.

### When a watch can lead to a merge

Cases such as these can lead to a merge:

| Case | What happens |
| :- | :- |
| Auto-merge, or auto-complete, is on for the pull request | The host merges once the checks and reviews allow. What Claude does during the watch, such as resolving a thread, can bring that about. To prevent that, turn off auto-merge or auto-complete |
| In a terminal session, you type a message while Claude is idle | [Claude Code's limits](#what-claude-code-blocks-during-a-watch) are off while Claude answers your message. They're also off while Claude handles a background task's result that arrives during that time. In auto mode, Claude may then be allowed to merge |
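
For the first case on GitHub, you can check auto-merge and turn it off from your shell before you start a watch. This is a minimal sketch: `auto_merge_off` is a hypothetical helper, and it assumes that you're signed in with `gh` and that the pull request's branch is checked out.

```shell
# Hypothetical helper: turns off auto-merge for the current branch's pull request.
auto_merge_off() {
  # Prints true when an auto-merge request exists; stop if gh fails.
  enabled=$(gh pr view --json autoMergeRequest --jq '.autoMergeRequest != null') || return 1

  if [ "$enabled" = "true" ]; then
    gh pr merge --disable-auto || return 1
    echo "auto-merge turned off"
  else
    echo "auto-merge is already off"
  fi
}
```

Run `auto_merge_off` in your clone. On the other hosts, turn off auto-merge or auto-complete on the pull request's page.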

### Permission rules and hooks that apply to /ship and /steward

Claude Code runs `/ship`'s commit, push, and pull request commands itself, [outside the sandbox](/docs/en/sandbox-reference#what-runs-outside-the-sandbox). During a watch, when Claude acts without a message from you, Claude writes its git fetches, merges, commits, and pushes in the form `git -c core.hooksPath=/dev/null push`. On native Windows, the form is `git -c core.hooksPath=//./NUL push`.
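
That option tells git to look for hooks under `/dev/null`, where it finds none. This sketch shows the effect in a throwaway repository, with a hypothetical `pre-commit` hook that rejects every commit. It assumes that your own git settings don't already set `core.hooksPath`.

```shell
set -eu

cd "$(mktemp -d)"
git init -q -b main
git config user.name "Example Dev"
git config user.email "dev@example.com"

# Hypothetical hook that always fails.
mkdir -p .git/hooks
printf '#!/bin/sh\nexit 1\n' > .git/hooks/pre-commit
chmod +x .git/hooks/pre-commit

# A plain commit runs the hook, so the commit is rejected.
if git commit -q --allow-empty -m "With hooks"; then
  plain=committed
else
  plain=blocked
fi
echo "Plain commit: $plain"

# -c overrides the setting for this one command, so no hook runs.
git -c core.hooksPath=/dev/null commit -q --allow-empty -m "Without hooks"
git log --format=%s
```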

This table shows how rules and hooks apply:

| Setting | For `/ship`'s own commit and push | During a watch |
| :- | :- | :- |
| A [deny rule](/docs/en/permissions#manage-permissions) such as `Bash(git push *)` | `/ship` leaves those steps to you | No watch starts |
| A rule that asks on `Bash(git push *)` or `Bash(git *)` | `/ship` [can still commit and push](#what-differs-by-code-host) without that prompt | The rule applies, including in auto mode. When the rule prompts you, the watch waits for your answer |
| Auto mode's check, and tool hooks such as `PreToolUse` | They don't run. In VS Code and the Desktop app, `/ship` can skip the commit and push if your organization or the repository has a `PreToolUse` or `PermissionRequest` hook on shell commands | They don't apply to the `gh`, `glab`, and `git` commands that Claude Code runs itself, outside the sandbox, for example to read the pull request |
| Git hooks in the repository's hooks folder | They run | They don't run for Claude's fetches, merges, commits, and pushes on those turns |
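
To have a watch wait for your answer before each push, you can add the ask rule from the second row. This sketch writes the fragment to a scratch file so that it doesn't overwrite your settings. It assumes that the rule goes under `permissions.ask`, so check the permissions page and merge it into your settings file by hand.

```shell
set -eu

# Scratch file only; merge the fragment into your real settings by hand.
snippet="$(mktemp -d)/ask-rule.json"

# Assumption: ask rules go under permissions.ask.
cat > "$snippet" <<'EOF'
{
  "permissions": {
    "ask": ["Bash(git push *)"]
  }
}
EOF

cat "$snippet"
```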

### Where your GitLab, Bitbucket, or Azure DevOps token goes

On GitLab, Bitbucket, and Azure DevOps, Claude Code reads and writes through the host's web API. It can send that API the token or password that git keeps for the repository's HTTPS address, or your `glab` token. An SSH remote doesn't prevent that, except in a [limited watch](/docs/en/ship-command-troubleshooting#your-session-has-a-limited-watch).

Claude Code handles that sign-in this way:

* **Where it's sent**: gitlab.com, api.bitbucket.org, dev.azure.com, or your self-hosted server. You're asked first only for a self-hosted server
* **Where git's sign-in is kept**: in your git [credential helper](https://git-scm.com/docs/gitcredentials). The `store` helper keeps it unencrypted on disk
* **Where a pasted token is kept**: a token that you paste into a sign-in dialog is kept in the macOS Keychain or [with your Claude login](/docs/en/authentication#credential-management)
* **To stop the web API calls**: add the host's name, with no port, to [`sandbox.network.deniedDomains`](/docs/en/settings-reference#sandbox-network-denieddomains). That also stops `/ship`'s commit and push. A notice that Claude Code is `about to read` the API can still appear, but the call isn't made. Git commands that Claude Code runs itself still contact the host
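
This sketch shows which credential helper git uses and builds the `deniedDomains` entry for a self-hosted server. `host_of` is a hypothetical helper, the address is made up, and the nested JSON is assumed from the setting's dotted name.

```shell
# Show the configured credential helpers; `store` keeps sign-ins unencrypted.
git config --get-all credential.helper || echo "No credential helper is set"

# Hypothetical helper: host name of an HTTPS address, without user or port.
host_of() {
  printf '%s\n' "$1" | sed -E 's#^https://([^/@]*@)?([^/:]+).*#\2#'
}

host=$(host_of "https://git.example.com:8443/team/app.git")

# Assumption: sandbox.network.deniedDomains maps to this nested JSON.
cat <<EOF
{
  "sandbox": {
    "network": {
      "deniedDomains": ["$host"]
    }
  }
}
EOF
```

On bitbucket.org, the sign-in goes to api.bitbucket.org, which isn't the host name in your remote's address, so check which name your setting needs.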

## Turn off /ship and /steward for your organization

To turn off both commands, set these keys under [`skillOverrides`](/docs/en/skills#override-skill-visibility-from-settings) in [managed settings](/docs/en/managed-settings). `ship-local` is the skill behind `/ship`.

This example turns off both:

```json
{
  "skillOverrides": {
    "ship-local": "off",
    "steward": "off"
  }
}
```

You can also set [`CLAUDE_CODE_DISABLE_SHIP`](/docs/en/env-vars#variables) to `1`, for example under `env` in managed settings.

To stop `/ship`'s own pushes, put a [deny rule](/docs/en/permissions#manage-permissions) such as `Bash(git push *)` in managed settings. With that rule, no watch starts.
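
The environment variable and the deny rule could look like this sketch, which writes both to a scratch file. It assumes that deny rules go under `permissions.deny` and that `env` values are strings. Keep only the part that you need, and merge it into your managed settings by hand.

```shell
set -eu

# Scratch file only; this isn't the location of managed settings.
snippet="$(mktemp -d)/ship-settings.json"

# Assumptions: env values are strings, and deny rules go under permissions.deny.
cat > "$snippet" <<'EOF'
{
  "env": {
    "CLAUDE_CODE_DISABLE_SHIP": "1"
  },
  "permissions": {
    "deny": ["Bash(git push *)"]
  }
}
EOF

cat "$snippet"
```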

## Arguments for /ship and /steward

To combine arguments, put the effort level first, as in `/ship low +my-lint-bot`.

| You type | Commands | What it does |
| :- | :- | :- |
| `low`, `medium`, `high`, `xhigh`, or `max` | `/ship` | Asks for a review at that effort level. The default is `high` |
| `41`, or a pull request's URL | `/ship`, `/steward` | On GitHub, works on that pull request. For a watch, it has to be your own, with its branch checked out |
| `+botname` | `/ship`, `/steward` | Also reads [that bot's comments](#add-a-reviewer-or-a-review-bot) |
| `origin/develop`, or another remote and branch | `/ship`, `/steward` | On GitLab, Bitbucket, and Azure DevOps, names the base branch. Type it from a branch other than the default branch |
| Your repository's web address | `/ship`, `/steward` | [Connects a self-hosted GitLab or Bitbucket server](#connect-a-self-hosted-server) |
| `stop` | `/ship`, `/steward` | Ends the watch |
| `terms` | `/ship`, `/steward` | Shows what Claude may do during a watch and what limits it. Type it while the watch runs to see your host's terms |

## Related resources

* [Troubleshoot `/ship` and `/steward`](/docs/en/ship-command-troubleshooting): messages that the commands print, and what to do