# Troubleshoot /ship and /steward
Source: https://code.claude.com/docs/en/ship-command-troubleshooting

Look up a message or a symptom from `/ship` or `/steward`: a missing command, nothing committed or pushed, a watch that didn't start, or one that stopped.

[`/ship`](/docs/en/ship-command) is a Claude Code command that opens a pull request or merge request on GitHub, GitLab, Bitbucket, or Azure DevOps. Claude reviews your change, then keeps working on the pull request from your session. This ongoing work is called a watch. `/steward` starts a watch on a pull request that's already open.

To find a message that Claude Code printed, search this page for its words.

The following table lists problems with `/ship` and `/steward` and the section that covers each:

| What happened | Go to |
| :- | :- |
| `/ship` isn't in the `/` menu, or Claude Code doesn't recognize it | [/ship isn't available in your session](#%2Fship-isn’t-available-in-your-session) |
| You typed the command and it printed a message without starting | [/ship or /steward printed a message and didn't start](#%2Fship-or-%2Fsteward-printed-a-message-and-didn’t-start) |
| It ran, and nothing was committed or pushed | [/ship committed or pushed nothing](#%2Fship-committed-or-pushed-nothing) |
| On your company's own GitLab or Bitbucket server, `/ship` opened nothing, or Claude can't see checks or comments | [Claude Code can't use a self-hosted server's web API](#claude-code-can’t-use-a-self-hosted-server’s-web-api) |
| Your repository is on GitLab, Bitbucket, or Azure DevOps | [/ship on GitLab, Bitbucket, or Azure DevOps](#%2Fship-on-gitlab-bitbucket-or-azure-devops) |
| The pull request is open, and Claude isn't following up on it | [No watch started](#no-watch-started) |
| Claude was following up, and stopped | [A watch stopped](#a-watch-stopped) |
| A message appeared while Claude was following up | [Messages during a watch](#messages-during-a-watch) |
| The pull request isn't what you expected | [Pull request results that you didn't expect](#pull-request-results-that-you-didn’t-expect) |
| A custom `/ship` or `/steward` command stopped working | [A custom /ship or /steward command stopped loading](#a-custom-%2Fship-or-%2Fsteward-command-stopped-loading) |

## /ship or /steward is missing or doesn't start

Start here when the command is missing, or when it prints a message and doesn't start.

### /ship isn't available in your session

`/ship` is missing from the `/` menu, typing it starts `/code-review`, or you see `Unknown command: /ship`. If you're in a cloud session, run `/ship` from the Claude Code CLI in your local clone instead.

On your own machine, take these steps:

1. Run `claude update` in your shell, then quit and start `claude` again. In VS Code or the Desktop app, update the extension or [the app](/docs/en/desktop#claude-code-version-in-the-code-tab) instead, then start a new session.
2. If `/ship` is still missing, quit and start `claude` once more, because a new feature [can take a second start](/docs/en/env-vars#first-session-after-an-install-or-upgrade) to show.
3. Outside the Desktop app, run `/status` at the Claude Code prompt. Its `Setting sources` line lists the settings that loaded. In each of your own [settings files](/docs/en/settings#find-or-create-your-settings-files), remove [`disableBundledSkills`](/docs/en/settings-reference#disablebundledskills) and any `ship-local` entry under [`skillOverrides`](/docs/en/skills#override-skill-visibility-from-settings). To change managed settings, ask your administrator.
4. Check whether your session [skips feature-flag fetching](/docs/en/env-vars#features-that-need-feature-flag-fetching). On a third-party provider or in a Claude apps gateway session, `/ship` requires Claude Code v2.1.331 or later. In any other session, unset any variable that turns fetching off, such as `DISABLE_TELEMETRY`. In the Desktop app with a third-party provider, `/ship` and `/steward` can be off, so run them from the CLI.
5. Check whether [`CLAUDE_CODE_DISABLE_SHIP`](/docs/en/env-vars#variables) is set, in your shell or under `env` in a settings file. Unset it, then quit and start `claude` again. The variable requires Claude Code v2.1.331 or later.
6. In a terminal session, run [`/plugin`](/docs/en/plugins/install#manage-installed-plugins) and turn on **Ship** on the **Built-in** tab if it's off.
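
Steps 3 through 5 can be checked together from your shell. This is a minimal sketch: `ship_blockers` is a hypothetical helper, and the three paths are your user settings file and the project's two settings files. It covers only the names in these steps and doesn't read managed settings.

```shell
# Hypothetical helper, not a Claude Code command.
# Prints each exported variable and each settings line that can hide /ship.
ship_blockers() {
  # Exported variables, which claude inherits from this shell
  for name in CLAUDE_CODE_DISABLE_SHIP DISABLE_TELEMETRY; do
    if printenv "$name" >/dev/null; then
      echo "environment: $name"
    fi
  done

  # Matching lines, with file name and line number, in each file argument
  for file in "$@"; do
    if [ -f "$file" ]; then
      grep -nHE 'disableBundledSkills|ship-local|CLAUDE_CODE_DISABLE_SHIP|DISABLE_TELEMETRY' "$file" || true
    fi
  done
}

# Your user settings file and the project's settings files
ship_blockers ~/.claude/settings.json .claude/settings.json .claude/settings.local.json
```

No output means that none of these names was found, not that `/ship` is available.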

### A skillOverrides entry turns off /ship or /steward

If you see `Skill "ship-local" is disabled via skillOverrides`, or the same message for `steward`, remove the command's [`skillOverrides`](/docs/en/skills#override-skill-visibility-from-settings) entry from your settings. To change an entry in managed settings, ask your administrator.

### /ship or /steward printed a message and didn't start

This table lists messages that `/ship` or `/steward` prints without starting, by their opening words, and what to do:

| Message | What to do |
| :- | :- |
| `This session was started by another session` | Run it in a session that you started yourself |
| `Usage: /ship` or `Usage: /steward` | Check what you typed against [the arguments](/docs/en/ship-command#arguments-for-%2Fship-and-%2Fsteward) |
| `Nothing started. /ship starts only from a line that you type`, the same for `/steward`, or `Nothing started. This line` | Type the command yourself at the Claude Code prompt |
| `Nothing started. Claude Code's built-in /ship is turned off while`, or the same for `/steward` | Unset the variable that the message names, such as `CLAUDE_CODE_DISABLE_SHIP`, then start Claude Code again |
| `/ship comes from the built-in plugin Ship` or `Nothing started. Claude Code's built-in /ship comes from the Ship plugin`, or the same for `/steward` | If the message names a setting such as `disableBundledSkills`, [remove the setting](#%2Fship-isn’t-available-in-your-session) first. In a terminal session on Claude Code v2.1.359 or later, run `/plugin` at the Claude Code prompt and turn on the **Ship** plugin on the **Built-in** tab. If your organization turned the plugin off, ask your administrator |
| `Nothing started. Claude Code's built-in /ship doesn't start in this kind of session`, or the same for `/steward` | You typed it somewhere such as `claude -p`. Run `claude` in a terminal and type the command there |
| `Nothing started. /ship is a command built into Claude Code`, or the same for `/steward` | You have another command with the same name, such as one from a plugin. To run that command, type its full name from the message or the `/` menu, such as `/my-plugin:ship`. To run the built-in command, type `/ship` or `/steward` again |
| `Bundled skills are disabled by your organization's policy` | Ask an Owner to turn on [**Plugins and skills**](https://claude.ai/admin-settings/skills?tab=policy) |
| `/ship didn't start:` or `/steward didn't start:` | The rest of the message says what to check. In plan mode, for example, [leave plan mode](/docs/en/permission-modes#switch-permission-modes), then run the command again |
| `/ship is turned off right now`, or the same for `/steward` | One cause is that `CLAUDE_CODE_DISABLE_SHIP` was set after the session started, for example under `env` in a settings file. Unset it, quit and start `claude` again, then run the command |
| `/ship can't start from a queued message` or `/steward can't start from a queued message` | Wait until Claude has finished, then run it again |

### The GitHub CLI isn't ready

`/ship` and `/steward` reach GitHub through the GitHub CLI, `gh`:

| Message | What to do |
| :- | :- |
| `GitHub CLI (gh) isn't installed` or `GitHub CLI (gh) isn't signed in` | Install it, run `gh auth login` in your shell, then run the command again |
| `Claude Code can't find GitHub CLI (gh)`, on [native Windows](/docs/en/setup#install-on-native-windows) | Install the GitHub CLI if you haven't. Quit Claude Code and the terminal, editor, or app that it runs in. Run `gh auth login` in a new terminal, then start Claude Code and run the command again |
| `gh couldn't tell me about a pull request here` | The words in parentheses say what failed. To see `gh`'s own error, run `gh pr view` in your shell. One cause is that none of your checkout's remotes is on a GitHub host that `gh` is signed in to. For GitHub Enterprise, run `gh auth login --hostname HOST` in your shell |
| `I can't watch the branch with git alone` or `I can't watch this branch:` | None of your checkout's remotes is on a GitHub host that `gh` is signed in to. For GitHub Enterprise, run `gh auth login --hostname HOST` in your shell, then run the command again. On another host, the message or the lines above it say what to fix, such as pushing the branch first. See [Open a pull request yourself](/docs/en/ship-command#open-a-pull-request-yourself) or [a self-hosted server's web API](#claude-code-can’t-use-a-self-hosted-server’s-web-api) |
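
To see whether `gh` is signed in to any host that your remotes use, you can compare the two lists yourself. This is a sketch that approximates the check and isn't how Claude Code does it. `remote_hosts` and `check_gh_hosts` are hypothetical helpers, and they assume remotes with `https`, `ssh`, or `git@host:path` addresses.

```shell
# Hypothetical helper: reads `git remote -v` output, prints each host once.
remote_hosts() {
  # Keep the address, then drop the scheme, the user, and the port or path
  awk '{ print $2 }' |
    sed -E -e 's#^[a-z+]+://##' -e 's#^[^@/]*@##' -e 's#[:/].*$##' -e '/^$/d' |
    sort -u
}

# Hypothetical helper: asks gh about each host in turn.
check_gh_hosts() {
  git remote -v | remote_hosts | while read -r host; do
    if gh auth status --hostname "$host" >/dev/null 2>&1; then
      echo "signed in: $host"
    else
      echo "not signed in: $host"
    fi
  done
}
```

Run `check_gh_hosts` in your checkout. For a GitHub host marked `not signed in`, run `gh auth login --hostname HOST`.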

## /ship committed or pushed nothing

In some cases, `/ship` leaves the commit or the push to you and says why. Its message can start with `Nothing committed or pushed`, `Nothing pushed`, `I didn't push anything`, `There is no pull request to watch`, or `This branch has no open pull request`. See also [/ship on GitLab, Bitbucket, or Azure DevOps](#%2Fship-on-gitlab-bitbucket-or-azure-devops).

In VS Code and the Desktop app, the message can say `didn't commit or push anything`. Causes there also include having [sandboxing](/docs/en/sandboxing) turned on and [some hooks](/docs/en/ship-command#permission-rules-and-hooks-that-apply-to-%2Fship-and-%2Fsteward). In those cases, commit on a branch other than the default branch and open the pull request yourself. Otherwise, find your case in the sections that follow and take the step that it gives. Either way, run `/ship` again afterward with the same arguments.

### Public repositories and files that /ship doesn't commit

`/ship` looks at the repository and at each changed file's name before it commits:

| Case | What to do |
| :- | :- |
| `For a public repository /ship doesn't commit anything for you` or `from this window /ship doesn't push to a public one` | Commit your work yourself, on a branch other than the default branch. If you're in VS Code or the Desktop app, switch to a terminal session |
| `By its name, this file may hold secrets` or `By their names, these files may hold secrets`, for a changed file such as `.env` or `password.txt` | If it holds no secret, commit your work yourself, on a branch other than the default branch. Otherwise, set it aside, for example with `git stash push -u -- <file>` in your shell |
| The message names empty files that you didn't create, such as `.bashrc` or `.gitconfig` | On Linux and WSL2, the [sandbox](/docs/en/sandboxing) keeps empty files in your checkout while a sandboxed command runs. The sandbox needs them until the command ends, so don't stash, commit, or delete them before then. Stop the command, for example from [`/tasks`](/docs/en/commands#all-commands), or wait for it to end, and the sandbox removes them. If they stay after every sandboxed command has ended, [remove the leftover files](/docs/en/errors#stale-sandbox-mask-files-left-by-a-killed-session) |
| `Your work changes files that can run code or set rules elsewhere`, for a file that configures git, CI, or a coding agent, such as `.gitignore` | Commit your work yourself, on a branch other than the default branch |
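
One way to set a secret file aside and commit the rest yourself is sketched here. `commit_without` is a hypothetical helper, the branch name and message in the example are placeholders, and it assumes that every other change in `git status` belongs in the commit.

```shell
# Hypothetical helper. Usage: commit_without <new-branch> <file> <message>
commit_without() {
  branch=$1
  secret=$2
  message=$3

  # Stash only the named file. -u lets the stash take an untracked file.
  # Then create the branch and commit everything that's left.
  git stash push -u -- "$secret" &&
    git switch -c "$branch" &&
    git add -A &&
    git commit -m "$message"
}
```

For example, run `commit_without my-change .env "Describe the change"`. Each step runs only if the one before it succeeded, so a failed stash commits nothing. `git stash pop` brings the file back.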

### Branches that /ship can't commit to or push

`/ship` needs a branch that it can commit to and push:

| Case | What to do |
| :- | :- |
| `there is nothing here to open one for`: you have no uncommitted changes, and every commit on the branch is already on the default branch, or merging them would change nothing there | Make a change, or check out the branch that holds your work |
| `you're on the default branch, which /ship never pushes` | Move your commits to a new branch, for example with `git switch -c <branch>` in your shell |
| You're in detached HEAD state, or in the middle of a rebase | Check out a branch, or finish the rebase |
| `A merge, rebase or similar is unfinished here` | Finish or abort the git operation. Aborting can discard work |
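
To tell which of these cases you're in, you can ask git directly. This is a rough sketch, not `/ship`'s own check. `branch_state` is a hypothetical helper that assumes git's default file-based storage, compares against your local copy of the default branch, and doesn't detect commits whose merge would change nothing.

```shell
# Hypothetical helper. Usage: branch_state <default-branch>
branch_state() {
  default=$1

  # Git keeps these files or folders while an operation is unfinished
  for marker in rebase-merge rebase-apply MERGE_HEAD CHERRY_PICK_HEAD REVERT_HEAD; do
    if [ -e "$(git rev-parse --git-path "$marker")" ]; then
      echo "unfinished operation: $marker"
      return 0
    fi
  done

  # symbolic-ref fails when HEAD points at a commit instead of a branch
  if ! current=$(git symbolic-ref -q --short HEAD); then
    echo "detached HEAD"
  elif [ "$current" = "$default" ]; then
    echo "on the default branch"
  elif [ -z "$(git status --porcelain)" ] &&
    [ "$(git rev-list --count "$default..HEAD")" -eq 0 ]; then
    echo "no changes and no new commits"
  else
    echo "no problem found on $current"
  fi
}
```

For example, run `branch_state main` if your default branch is `main`. The unfinished-operation check comes first because HEAD is also detached during a rebase.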

### Deny rules that forbid a commit or push

A [deny rule](/docs/en/permissions#manage-permissions), such as `Bash(git push *)`, can forbid the commit, the push, or opening the pull request. If whoever set the rule agrees, take those steps yourself.

A watch needs `git commit` and `git push` as well. If the rule forbids one of them, [have it removed](#a-tool-rule-or-hook-blocks-a-watch) before you run `/ship` again.
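
To find the file that holds such a rule, you can search your settings for rules on `git` and `gh`. This is a minimal sketch: `git_rules` is a hypothetical helper, and the three paths are assumptions about where your settings live.

```shell
# Hypothetical helper: prints each line with a Bash(git ...) or Bash(gh ...) rule.
# It matches text only, so it shows allow and ask rules as well as deny rules.
git_rules() {
  for file in "$@"; do
    if [ -f "$file" ]; then
      grep -nHE 'Bash\((git|gh)[ :*)]' "$file" || true
    fi
  done
}

# Assumption: these are your settings files
git_rules ~/.claude/settings.json .claude/settings.json .claude/settings.local.json
```

Open each match to see which list it's in.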

### Your pull request is already open

Messages such as these mean that `/ship` left newer work off your open pull request:

| Message | What it means | What to do |
| :- | :- | :- |
| `/ship didn't commit your uncommitted work` | Causes include a public repository, auto-merge turned on, and a merge or cherry-pick in progress. If [no watch can start](#no-watch-started), the review covers your uncommitted work. Otherwise, a review doesn't cover it, and your unpushed commits [can go up with Claude's next push](/docs/en/ship-command#keep-working-while-a-watch-runs) | If the message gives a `git push` line, commit the work yourself, then run that line. Otherwise, run `/ship` again when the message says to |
| `Nothing pushed` or `Nothing committed or pushed`, with a sentence about your unpushed commits, in a terminal | `/ship` didn't push those commits, for example because a file in them has a name such as `password.txt`. No watch starts, and a running watch on that pull request in this session ends | If the commits should go up, run the `git push` line in the message. If not, take the file out of every unpushed commit. Then run `/ship` again |
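
Before you decide whether the commits should go up, you can list what's in them. This sketch uses two hypothetical helpers. Because `/ship` sets no upstream, they list the commits that aren't on any branch of the `origin` remote.

```shell
# Hypothetical helper: every file that an unpushed commit touches, once each.
unpushed_files() {
  git log --name-only --format= HEAD --not --remotes=origin | sed '/^$/d' | sort -u
}

# Hypothetical helper: the unpushed commits that touch one file.
unpushed_commits_touching() {
  git log --format='%h %s' HEAD --not --remotes=origin -- "$1"
}
```

For example, run `unpushed_commits_touching password.txt`. Deleting the file in a new commit leaves it in the earlier commits, so those need rewriting, for example with an interactive rebase.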

### GitHub Enterprise and forks

The following table shows what to do when `/ship` prints one of these messages and doesn't open the pull request:

| Message | What to do |
| :- | :- |
| `doesn't show a sign-in there` | For GitHub Enterprise, run `gh auth login --hostname HOST` in your shell |
| `can't tell that the remote` | Push the branch and open the pull request yourself |

From a fork, push the branch and open the pull request yourself, then run `/ship`. To start a watch, make sure your checkout also has a remote for the repository that the pull request goes to.
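
The git side of the fork steps can be sketched as follows. `push_from_fork` is a hypothetical helper, and it assumes that `origin` is your fork and that `upstream` is the name for the repository that the pull request goes to.

```shell
# Hypothetical helper. Usage: push_from_fork <branch> <target-repository-url>
push_from_fork() {
  branch=$1
  target_url=$2

  # Assumption: the target remote is named upstream. Add it if it's missing.
  if ! git remote get-url upstream >/dev/null 2>&1; then
    git remote add upstream "$target_url" || return 1
  fi

  # Assumption: origin is your fork
  git push -u origin "$branch"
}
```

Run it before a watch starts, because `git remote add` and `git push -u` change git's settings, which ends a running watch.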

## /ship on GitLab, Bitbucket, or Azure DevOps

On [GitLab, Bitbucket, or Azure DevOps](/docs/en/ship-command#set-up-%2Fship-and-%2Fsteward), if you see a message about signing in, follow any steps that it lists. The message can start `Sign in to GitLab so` or `git gave Claude Code no sign-in for`.

If a message mentions `gh` or GitHub, run `git remote -v` in your shell. If the output lists a remote on github.com, `/ship` and `/steward` treat the checkout as a GitHub one. If you don't need that remote, remove it, as in `git remote remove upstream`.
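
To pick out only the remotes on github.com, you can filter that output. This is a small sketch with a hypothetical helper, `github_remotes`. It matches the address text, so it misses an SSH host alias that points at github.com.

```shell
# Hypothetical helper: reads `git remote -v` output and prints the name of
# each remote whose address is on github.com.
github_remotes() {
  awk '$2 ~ "(^|[@/])github[.]com[:/]" { print $1 }' | sort -u
}
```

Run `git remote -v | github_remotes` in your checkout.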

### Claude Code can't use a self-hosted server's web API

These signs can mean that Claude Code can't use your GitLab or Bitbucket server's web API yet:

| Message | What to do |
| :- | :- |
| `gh can't read a pull request from this checkout` or `Claude can't see checks or comments on` | [Set up your server](/docs/en/ship-command#connect-a-self-hosted-server) from a terminal |
| `because it doesn't trust the server's certificate` | One cause is that your company's own certificate authority (CA) signed the server's certificate. Set [`NODE_EXTRA_CA_CERTS`](/docs/en/network-config#custom-ca-certificates) to the path of the CA's certificate file, then restart Claude Code |
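
For the certificate message, one way to set the variable for a terminal session is sketched here. `use_company_ca` is a hypothetical helper, and the path in the example is a placeholder for your own CA file in PEM format.

```shell
# Hypothetical helper. Usage: use_company_ca <path-to-ca-file>
use_company_ca() {
  # Loose check that the file is readable and holds a PEM certificate header
  if grep -q 'BEGIN CERTIFICATE' "$1" 2>/dev/null; then
    export NODE_EXTRA_CA_CERTS="$1"
  else
    echo "not a readable PEM file: $1" >&2
    return 1
  fi
}
```

For example, run `use_company_ca /path/to/company-ca.pem && claude`. The variable lasts only as long as that shell, so add it to your shell's profile to keep it.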

### /ship didn't commit or push by itself

If a message starts `/ship didn't commit or push by itself` or `Nothing pushed:`, the words after that give the cause. In VS Code and the Desktop app, the message starts `/ship didn't commit or push anything`. When you next type `/ship` or `/steward`, include any base branch that you named, as in `/ship origin/develop`.

| Message | What it means | What to do |
| :- | :- | :- |
| `A permission rule or a hook in this session applies` | A [permission rule](/docs/en/permissions#manage-permissions) asks about a command such as `git push`, or a [hook](/docs/en/hooks) on shell commands comes from a source such as managed settings, an agent, or a skill | If Claude offers to push after the review, accept, open the merge request or pull request, and type `/steward`. Otherwise, [push your branch yourself](/docs/en/ship-command#open-a-pull-request-yourself). Some hooks also [block a watch](#a-tool-rule-or-hook-blocks-a-watch) |
| `Claude Code's network settings, your organization's policy` | A setting or a policy stops the web API call, for example [the host in `sandbox.network.deniedDomains`](/docs/en/ship-command#where-your-gitlab-bitbucket-or-azure-devops-token-goes), or a [managed domain allowlist](/docs/en/settings-reference#sandbox-network-allowmanageddomainsonly) without `api.bitbucket.org` | For a network setting, change it if whoever set it agrees. Otherwise, [push your branch yourself](/docs/en/ship-command#open-a-pull-request-yourself) |
| `Nothing pushed: the sandbox is on` or `Claude Code's sandbox is on, and` | The [sandbox](/docs/en/sandboxing) blocks your code host or the watch | Take the step that the message gives, or [push your branch yourself](/docs/en/ship-command#open-a-pull-request-yourself) |
| `Claude Code's sandbox would stop the watch`, before v2.1.352 | For example, the [sandbox](/docs/en/sandboxing) is on and the session isn't in auto mode | If you aren't in auto mode, [switch to auto mode](/docs/en/permission-modes#switch-permission-modes), then run `/ship` again. Otherwise, [push your branch yourself](/docs/en/ship-command#open-a-pull-request-yourself) and follow its checks and comments on your host |
| `may land merge request` or `may land pull request` | Your merge request or pull request is already open, and the host may merge it by itself, as with auto-merge on | To keep it from merging without your newer work, turn off auto-merge on GitLab or cancel auto-complete on Azure DevOps. On bitbucket.org, remove the pull request from the merge queue. Then commit that work and run `git push <remote> <branch>` in your shell |
| `Couldn't reach`, or `didn't answer, or it has no branches yet` | For example, the host redirects your remote's address | Run `git ls-remote <remote>` in your shell. If it prints `warning: redirecting to` and an address, run `git remote set-url <remote>` with that address, then run `/ship` again. Otherwise, follow any steps in the message, or [push the branch yourself](/docs/en/ship-command#open-a-pull-request-yourself) |
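
The redirect check in the last row can be sketched as follows. `suggest_set_url` is a hypothetical helper that prints the command instead of running it, so that you can check the new address first.

```shell
# Hypothetical helper. Usage: suggest_set_url <remote>
suggest_set_url() {
  # Keep git's stderr, drop the ref list, and force untranslated messages
  new_url=$(LC_ALL=C git ls-remote "$1" 2>&1 >/dev/null |
    sed -n 's/^warning: redirecting to //p')

  if [ -n "$new_url" ]; then
    echo "git remote set-url $1 $new_url"
  else
    echo "no redirect reported for $1"
  fi
}
```

For example, run `suggest_set_url origin`.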

If `/ship` starts the review, commits nothing, and prints no `/ship didn't commit or push` message, [push your branch yourself](/docs/en/ship-command#open-a-pull-request-yourself). Causes include:

* A Claude Code version before v2.1.348
* A self-hosted server [whose web API Claude Code can't use](#claude-code-can’t-use-a-self-hosted-server’s-web-api), or for which you answered **No** or **Not now** to [the question about your server](/docs/en/ship-command#connect-a-self-hosted-server)
* A gitlab.com, bitbucket.org, or Azure DevOps remote whose address uses an SSH host alias. First switch the remote to its `https` address, ending in `.git` on GitLab
* A new branch, if the clone has more than one remote or your [network settings](/docs/en/ship-command#where-your-gitlab-bitbucket-or-azure-devops-token-goes) block the host
* In VS Code or the Desktop app, a project [hook on shell commands](#a-tool-rule-or-hook-blocks-a-watch), if your branch is already on the remote. The hook also blocks `/steward` until you change it
* A session with a [limited watch](#your-session-has-a-limited-watch), such as one that uses a Claude API key or Amazon Bedrock
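
For the SSH host alias case, the `https` address can often be built from the old one. This is a sketch for gitlab.com and bitbucket.org remotes written as `user@alias:path`. `https_url` is a hypothetical helper, and the alias and project in the comment are made up. Azure DevOps uses different paths for SSH and HTTPS, so copy that address from the host instead.

```shell
# Hypothetical helper. Usage: https_url <ssh-address> <real-host>
# Example: https_url git@work-gitlab:group/project.git gitlab.com
# prints https://gitlab.com/group/project.git
https_url() {
  repo_path=${1#*:}            # drop the user and alias, up to the first colon
  repo_path=${repo_path%.git}  # drop .git so that it's added exactly once
  echo "https://$2/$repo_path.git"
}
```

To switch a GitLab remote named `origin`, run `git remote set-url origin "$(https_url "$(git remote get-url origin)" gitlab.com)"`.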

### A watch misses checks or comments

These messages mean that Claude can't see a check or a comment, when `/ship` starts or during a [watch](/docs/en/ship-command#what-claude-does-during-a-watch). When you type `/steward` again, include any [arguments](/docs/en/ship-command#arguments-for-%2Fship-and-%2Fsteward) that you used.

| Message | What to do |
| :- | :- |
| `rejected your token`, `rejected your sign-in`, `refused access to this repository`, `refused git's saved`, or `refused your saved sign-in` | Follow the steps under that message to replace your [saved token](/docs/en/ship-command#sign-in-to-your-code-host), or type `/steward` to get them. Then retype the `/ship` or `/steward` command that first printed the message |
| `Watch its comments yourself` | Type `/steward` again in a terminal. On bitbucket.org, one cause is a token that lacks a scope, so [paste a new token](/docs/en/ship-command#sign-in-to-your-code-host) if you're asked for one |
| `Claude can't see checks or comments on` | Claude Code couldn't use the host's web API when the watch started. Type `/ship terms`. If it gives a cause, fix it, then type `/steward` again. For a self-hosted server, see [Claude Code can't use a self-hosted server's web API](#claude-code-can’t-use-a-self-hosted-server’s-web-api). On [a host of another kind](/docs/en/ship-command#connect-a-self-hosted-server), such as Gitea, watch checks and comments yourself |
| `Claude Code found no open` | Your branch needs exactly one open merge request or pull request, opened by the account of your [saved token](/docs/en/ship-command#sign-in-to-your-code-host) and not from a fork. If yours goes into another branch, type `/ship stop`, then `/steward origin/<branch>`. Otherwise, open one into the branch that the message names, or close the extra ones |

If Claude skips a reviewer's comments in a private repository on bitbucket.org or Azure DevOps, [allow that reviewer](/docs/en/ship-command#add-a-reviewer-or-a-review-bot).

### Claude skips a review bot's comments

To add a bot, type `/steward +` followed by the bot's name. The name to use depends on your host:

* **GitHub**: its username, without `[bot]`
* **GitLab**: the username of a project member or GitLab Duo
* **bitbucket.org**: its display name, with spaces and punctuation removed. In a public repository, the bot has to be a default reviewer
* **Bitbucket Data Center**: the name at the end of its profile's web address
* **Azure DevOps**: its sign-in email address or account ID
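
The GitHub and bitbucket.org rules change the name that you see on the host. This sketch shows one reading of them, with hypothetical helpers and made-up bot names. It assumes ASCII names and leaves capitalization as it is.

```shell
# Hypothetical helper: drops a trailing [bot] from a GitHub username.
github_bot_name() {
  printf '%s\n' "$1" | sed 's/\[bot\]$//'
}

# Hypothetical helper: drops spaces and punctuation from a display name.
bitbucket_bot_name() {
  printf '%s' "$1" | tr -d '[:space:][:punct:]'
  echo
}

github_bot_name 'example-reviewer[bot]'  # prints example-reviewer
bitbucket_bot_name 'Review Bot (CI)'     # prints ReviewBotCI
```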

### Your session has a limited watch

If your session [doesn't get `/ship`'s commit and push](/docs/en/ship-command#what-differs-by-code-host), [open the pull request yourself](/docs/en/ship-command#open-a-pull-request-yourself), then type `/ship`. The watch that follows resolves conflicts and pushes fixes. It doesn't support replies, resolving threads, re-runs, CI logs, optional Azure DevOps checks, or adding a reviewer or a bot.

On gitlab.com, bitbucket.org, and dev.azure.com, a limited watch can also read checks and new comments, unless the [HIPAA configuration](/docs/en/hipaa-setup) is applied or `CLAUDE_CODE_DISABLE_NONESSENTIAL_TRAFFIC` is set. To let it read them, create a token on your host and save it in git. The watch also needs a terminal session, an HTTPS remote, and a pull request that's open when the watch starts.
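
One way to save a token in git is `git credential approve`, which hands it to your credential helper. This is a sketch under assumptions: `save_token` is a hypothetical helper, a credential helper is already set, and the username is the one that your host expects for that kind of token.

```shell
# Hypothetical helper. Usage: save_token <host> <username>
save_token() {
  # Read the token without showing it or leaving it in shell history
  printf 'Token: ' >&2
  stty -echo 2>/dev/null || true
  read -r token
  stty echo 2>/dev/null || true
  printf '\n' >&2

  # Assumption: credential.helper is set. Without one, git stores nothing.
  printf 'protocol=https\nhost=%s\nusername=%s\npassword=%s\n\n' \
    "$1" "$2" "$token" | git credential approve
  unset token
}
```

For example, run `save_token gitlab.com your-username`. To see which helper is set, run `git config credential.helper`.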

## No watch started

A watch is Claude's ongoing work on your pull request, which starts after `/ship`'s review or when you type `/steward`. In some cases, no watch starts and Claude says why. Its message can contain `/steward didn't start.`, `I can't watch`, or `is running on pull request`.

Fix the cause, then type one of these commands, with any base branch that you named:

* **`/ship`**: if the message says to run `/ship` again, or your branch on GitHub has no pull request
* **`/steward`**: in other cases, to start the watch with no second review. If your branch has no pull request, [open one](/docs/en/ship-command#open-a-pull-request-yourself) first

### Your pull request or branch isn't ready for a watch

Check the pull request and your checkout first:

| Cause | What to do |
| :- | :- |
| On GitHub, the branch has no pull request, and `/steward` doesn't open one | See [/ship committed or pushed nothing](#%2Fship-committed-or-pushed-nothing) |
| The pull request's branch isn't checked out in this session | Check it out |
| The pull request has a [PR Steward](/docs/en/pr-steward) label, such as `claude-pr-steward-watching` | To take over the pull request, [stop PR Steward](/docs/en/pr-steward-pull-requests#start-or-stop-pr-steward-on-one-pull-request) and pull the branch |
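
On GitHub, you can check the last two causes from your shell. This is a sketch: `watch_problems` is a hypothetical helper, and it looks only for the `claude-pr-steward-watching` label.

```shell
# Hypothetical helper. Usage: watch_problems <pull-request-number>
watch_problems() {
  # Compare the pull request's branch with the one that's checked out
  head_branch=$(gh pr view "$1" --json headRefName --jq .headRefName) || return 1
  current=$(git symbolic-ref -q --short HEAD || true)
  if [ "$current" != "$head_branch" ]; then
    echo "check out $head_branch"
  fi

  # Look for the claude-pr-steward-watching label
  gh pr view "$1" --json labels --jq '.labels[].name' |
    sed -n 's/^claude-pr-steward-watching$/PR Steward label: &/p'
}
```

No output means that the pull request's branch is checked out and the pull request doesn't have that label.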

### A session setting blocks a watch

Some settings of the session keep a watch from starting:

| Cause | What to do |
| :- | :- |
| The session is in `bypassPermissions` mode | [Switch to a permission mode](/docs/en/permission-modes#switch-permission-modes) other than `bypassPermissions` or plan mode |
| `this session runs in the background` | Open a new terminal in the checkout that holds the branch, run `claude`, and type `/steward` there |
| A message about an entry `on your PATH`, such as `entry 2 of 9 on your PATH is empty (a stray colon)` | Take the entry out of `PATH`, or write it as a full path. Edit `PATH` in your shell's profile or Windows environment variables, and in any `env` block of your Claude Code settings that sets `PATH`. On native Windows, also remove the line that adds the entry, such as `./node_modules/.bin`, from any [hook](/docs/en/hooks#persist-environment-variables), `~/.bashrc`, or `~/.bash_profile`. Quit Claude Code, start it again from a new terminal, then type `/steward` |
| Your `PATH` holds a folder inside the checkout. This happens, for example, when you activate a Python virtual environment that's in the checkout, or start `claude` through `npx` or a package script | To start a session without that folder, run `deactivate` in your shell if you use a virtual environment, then start `claude` directly |
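
To find the `PATH` entries that the last two rows describe, you can scan the variable yourself. This sketch approximates the check and isn't Claude Code's own. `path_problems` is a hypothetical helper that assumes a colon-separated `PATH` and doesn't follow symbolic links.

```shell
# Hypothetical helper. Usage: path_problems <PATH value> <checkout root>
path_problems() {
  printf '%s\n' "$1" | awk -F: -v root="$2" '{
    for (i = 1; i <= NF; i++) {
      if ($i == "")
        printf "entry %d of %d is empty\n", i, NF
      else if (substr($i, 1, 1) != "/")
        printf "entry %d of %d is not a full path: %s\n", i, NF, $i
      # The added slashes keep /repo-tools from matching the root /repo
      else if (index($i "/", root "/") == 1)
        printf "entry %d of %d is inside the checkout: %s\n", i, NF, $i
    }
  }'
}
```

Run `path_problems "$PATH" "$(git rev-parse --show-toplevel)"` in the shell that you start `claude` from.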

### A tool, rule, or hook blocks a watch

A watch on a GitHub pull request needs `gh`, `git commit`, and `git push`, and it doesn't start where a project's hook could approve commands:

| Cause | What to do |
| :- | :- |
| `gh` isn't installed or signed in | See [The GitHub CLI isn't ready](#the-github-cli-isn’t-ready) |
| `this gh is too old for a watch` | Update the GitHub CLI to 2.63 or later, then type `/steward` |
| A deny rule forbids a command that the watch needs, such as `git push` | Claude's message names the command and the settings that hold the rule. If whoever set it agrees, remove it there. To change a rule in managed settings, ask your administrator |
| The project sets a hook that could approve commands, for example a `PreToolUse` or `PermissionRequest` [hook](/docs/en/hooks) on shell commands in the checkout's `.claude/settings.json` | Follow the message, which names the file and says what to change |
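
To check your GitHub CLI against the 2.63 minimum, compare the version parts as numbers. This is a minimal sketch: `gh_new_enough` is a hypothetical helper, and it assumes that the first line of `gh --version` reads like `gh version 2.63.0`.

```shell
# Hypothetical helper: reads `gh --version` output, succeeds for 2.63 or later.
# Assumption: the version is the third word of the first line.
gh_new_enough() {
  awk 'NR == 1 {
    split($3, v, ".")
    major = v[1] + 0
    minor = v[2] + 0
    ok = (major > 2 || (major == 2 && minor >= 63))
  }
  END { exit (ok ? 0 : 1) }'
}
```

Run `gh --version | gh_new_enough || echo "update gh"`. A text comparison would rank 2.9 above 2.63, which is why the helper splits the version.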

### Cases where no watch can start

In these cases, `/ship` can still review your change:

* On native Windows, [Git for Windows](/docs/en/setup#install-on-native-windows) is missing or Claude Code is [older than v2.1.339](/docs/en/setup#update-claude-code)
* On GitHub, someone else opened the pull request
* On GitHub, you can't push to the repository that the pull request goes to, and another person has commented or reviewed. If this happens while a watch is running, the watch ends

## A watch stopped

A watch is Claude's ongoing work on your pull request, which starts after `/ship`'s review or when you type `/steward`. After one ends, look for a line that starts `Stopped watching`, which gives the reason.

To start the watch again, type the command that the line gives, if it gives one. To check whether a watch is still running, type [`/tasks`](/docs/en/ship-command#check-whether-a-watch-is-running) in a terminal session while Claude is idle.

Each reason in this table can follow "because" in the `Stopped watching` line:

| Reason | What happened, or what to do |
| :- | :- |
| `the watch was cancelled`, or `its check-in was cancelled` | You pressed `Esc` or `Ctrl+C` at the prompt or while Claude was working, or stopped the task in `/tasks`. Claude's messages call its work on the pull request a check-in. An `Esc` that closes the `/tasks` list leaves a watch running |
| `the watch couldn't go on` | Type the command that the line gives. If the watch doesn't start, Claude says why |
| `a watch doesn't carry over when a session is resumed` | The process that ran the watch has ended, for example because you closed the terminal. Running `claude --continue` in your shell brings back the conversation without the watch |
| `you moved to another session` | Running `/clear`, `/resume`, or `/branch` can move you to another session |
| `another loop took its place`, or `its check-ins were replaced` | You started a `/loop` |
| `your new command took over this session` | You ran `/ship` or `/steward` again |
| `a deny rule now blocks a command that the watch runs`, or `a deny rule now forbids a command that the watch runs` | To see the rule, type `/permissions` in a terminal session or look in your [settings files](/docs/en/settings#settings-files-and-who-they-affect). See [A tool, rule, or hook blocks a watch](#a-tool-rule-or-hook-blocks-a-watch) |
| `the watch reached its time limit` | About seven days passed |
| `Claude's last turn` or `the watch had no next check-in set` | Claude didn't set a next check-in during its last turn. For example, the turn ended in an error, or you declined a permission prompt. If the line says `Fix that first`, fix the error above it. To start the watch again, type the command that the line gives. Before v2.1.339, the line says `the watch stalled`, and before v2.1.331, `no next check-in was set` |
| `this session is in plan mode` | [Leave plan mode](/docs/en/permission-modes#switch-permission-modes), then type the command that the line gives |
| `this session runs in the background` | Open a new terminal in the checkout that holds the branch, run `claude`, and type the command that the line gives |
| `you asked` | You typed `/ship stop` or `/steward stop` |
| A reason that says what changed, such as `git's settings changed`, `git's settings for this repository changed`, or `one of Claude Code's settings, hooks, or skills for this project changed` | See [A file that the watch relies on changed](#a-file-that-the-watch-relies-on-changed) |
| `a file that gh, git, or /steward relies on changed` | See [A file that the watch relies on changed](#a-file-that-the-watch-relies-on-changed) |
| `a file that git or /steward relies on changed` | See [A file that the watch relies on changed](#a-file-that-the-watch-relies-on-changed) |

Where a row gives two wordings, the second is the one from before v2.1.331, unless the row names other versions.

`Nothing to stop. This session isn't watching a pull request`, or `No pull request is being watched in this session`, means that you typed `/ship stop` or `/steward stop` and no watch was running. Scroll up for a `Stopped watching` line.

### A file that the watch relies on changed

When something changes a file that `gh`, `git`, or `/steward` relies on, your watch ends. Check files such as these for changes:

* **Git's settings**: `git push -u`, `git branch -u`, and `git remote add` change them. An editor such as VS Code can also add a setting to `.git/config` when it opens the repository or you switch back to it
* **`.claude/settings.local.json`**: Claude Code writes it when you answer a permission prompt with "Yes, and don't ask again"

Review the change, then type the command that the `Stopped watching` line gives to start the watch again.
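
If this keeps happening, a snapshot taken before the watch shows what changed. This is a sketch: `watch_files` is a hypothetical helper that covers only the two files named above, and it assumes that you run it from the top folder of an ordinary checkout.

```shell
# Hypothetical helper: prints each file that exists, under a line with its name.
watch_files() {
  for file in .git/config .claude/settings.local.json; do
    if [ -f "$file" ]; then
      echo "== $file"
      cat "$file"
    fi
  done
}

# Before the watch: save a snapshot in a temporary file outside the checkout
before=$(mktemp)
watch_files > "$before"
```

After the watch stops, run `watch_files | diff "$before" -` in the same shell.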

## Messages during a watch

These messages appear in your session during a watch:

| Message, or what you see | What to do |
| :- | :- |
| `Claude Code did not run this`, or `Not run · permission denied` | Claude tried a step, and a [limit on the watch](/docs/en/ship-command#what-claude-code-blocks-during-a-watch) or one of your rules or hooks refused it. Claude's messages call those limits "the fence". The message also appears if the watch has already ended |
| `In this session there's a way around`, followed by `the watch's limits`, `these limits`, or `my limits` | A setting in your session, such as a rule, a hook, a plugin, or the sandbox, lets some commands past the [limits on the watch](/docs/en/ship-command#what-claude-code-blocks-during-a-watch). The text after the message names it. To see your rules, type `/permissions` in a terminal session or look in your [settings files](/docs/en/settings#settings-files-and-who-they-affect). To end the watch while you decide, type `/steward stop` |
| A line such as `1 comment not read (no write access, or a bot that you haven't named)` | Open the link in the message to read the comment that Claude skipped. If you agree with it, tell Claude what to change. To have Claude read comments from a bot, or from a reviewer in a private bitbucket.org or Azure DevOps repository, see [Add a reviewer or a review bot](/docs/en/ship-command#add-a-reviewer-or-a-review-bot) |
| `gh couldn't say where the pull request's head and base stand` | Claude Code refused one of Claude's pushes. To see `gh`'s own error, run `gh pr view` in your shell. Before v2.1.331, one cause is a GitHub CLI older than 2.63. To check your version, run `gh --version` in your shell. If it's older, update it, then type `/steward` to start the watch again |
| `A watch is on`, `The watch's limits still hold`, or `/ship is still starting` (or the same for `/steward`), after you press `←` or type `/background` | Claude Code doesn't move a session to the background while a watch is on. To move it, first take the step that the message names, such as typing `/steward stop`, which ends the watch |
| `Claude resuming /loop wakeup` or `/steward --tend` in the session | Claude Code enters these lines when Claude checks the pull request during a watch. You don't need to do anything and can keep working |
| `has stalled` | Claude has stopped checking. If the session stays idle, the watch ends within an hour. If you see `Fix that first` in the message, fix the error above it. To restart the watch, type the command in the message, such as `/steward 41` |
| `is waiting. Claude's last turn` or `is still waiting on an error` | If the message says that a sign-in or access failed, [look up the error above it](/docs/en/errors) and fix that first. To retry now, send Claude a message, which [can lift the watch's limits for that turn](/docs/en/ship-command#when-a-watch-can-lead-to-a-merge) |
| `terminal prompts disabled` or `Cannot prompt because user interactivity has been disabled` | Git needed a sign-in for the remote and couldn't ask you for one. [Save a git sign-in for a watch](#save-a-git-sign-in-for-a-watch) |
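
For the `gh couldn't say where the pull request's head and base stand` message, the version check can be scripted. This sketch assumes that the first line of `gh --version` looks like `gh version 2.63.0 (date)`. The function name is hypothetical:

```shell theme={null}
# Hypothetical helper: succeeds when the `gh --version` text in $1 is older than 2.63
gh_is_older_than_2_63() {
  # Assumption: the version number is the third word of the first line
  version=$(printf '%s\n' "$1" | awk 'NR == 1 { print $3 }')
  major=${version%%.*}
  rest=${version#*.}
  minor=${rest%%.*}
  # Compare as numbers so that 2.7 counts as older than 2.63
  [ "$major" -lt 2 ] || { [ "$major" -eq 2 ] && [ "$minor" -lt 63 ]; }
}

# Check the installed GitHub CLI, if there is one
if command -v gh >/dev/null 2>&1 && gh_is_older_than_2_63 "$(gh --version)"; then
  echo "Update gh, then type /steward to start the watch again"
fi
```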

### Save a git sign-in for a watch

If git can't ask you for a sign-in during a watch, save one that git can use without asking. Open a second terminal in your checkout, then run the shell commands for your message and host:

* **`terminal prompts disabled` on GitHub**: run `gh auth setup-git`, which sets up git to use your `gh` sign-in for all your repositories on GitHub
* **`Cannot prompt because user interactivity has been disabled`**: git already has a credential helper, so run `git push --dry-run --no-verify origin HEAD` and sign in when git asks

If you see `terminal prompts disabled` on a host other than GitHub, take these steps in that terminal to save a sign-in:

1. Run `git config credential.helper` to check for a credential helper.
2. If it prints nothing or `cache`, follow `git help credentials` to set up a helper that keeps your sign-in. Git's `store` helper saves it unencrypted on disk.
3. Run `git push --dry-run --no-verify origin HEAD` and sign in when git asks.
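
The steps above can be sketched as two shell functions. The function names are hypothetical, and treating `cache` with options (such as a timeout) the same as plain `cache` is an assumption. The sketch stops at step 2 instead of choosing a helper for you:

```shell theme={null}
# Hypothetical helper: fails when $1 is empty or names the cache helper
helper_keeps_sign_in() {
  case "$1" in
    # Assumption: "cache" followed by options counts as "cache"
    "" | cache | "cache "*) return 1 ;;
    *) return 0 ;;
  esac
}

# Hypothetical helper: run it in a second terminal in your checkout
save_git_sign_in() {
  # Step 1: git config exits with a nonzero status when the key isn't set
  helper=$(git config credential.helper || true)
  # Step 2: stop if no helper would keep the sign-in
  if ! helper_keeps_sign_in "$helper"; then
    echo "Set up a credential helper first. See: git help credentials" >&2
    return 1
  fi
  # Step 3: contact the remote so that git asks you to sign in
  git push --dry-run --no-verify origin HEAD
}
```

In step 3, `--dry-run` keeps git from sending any updates, and `--no-verify` skips the `pre-push` hook.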

When you run `gh auth setup-git` or set up a helper, [the watch ends](#a-file-that-the-watch-relies-on-changed). To restart a watch that ended, type `/steward` at the Claude Code prompt and repeat any `+botname` or base branch that you named.

## Pull request results that you didn't expect

Start here when `/ship` ran, and something on your code host or in your repository surprised you:

| What you see | Why, and what to do |
| :- | :- |
| The pull request's title, or the commit message, is a line such as `Update greet.py and 1 more` | `/ship` falls back to that line when Claude can't write one from the session's conversation, for example in a session where you didn't discuss the change. Edit the title and description on your code host. Next time, run `/ship` in the session where you made the change, or commit your work yourself first, on a branch other than the default branch |
| Claude pushed commits or answered a reviewer before you saw them | In auto mode, or where your rules or the sandbox allow a command, Claude takes those steps during a watch without asking you first. See [Ask Claude to check with you first](/docs/en/ship-command#ask-claude-to-check-with-you-first) |
| New uncommitted changes didn't reach the open pull request | See [Your pull request is already open](#your-pull-request-is-already-open) |
| `Not in the commit:`, followed by a file such as `CLAUDE.md` or a GitHub Actions workflow | To add the file to the pull request, commit it on the pull request's branch once the pull request is open. Then [run `git push origin <branch>`](/docs/en/ship-command#keep-working-while-a-watch-runs) in your shell |
| `git pull` or `git push` asks for an upstream branch | `/ship` sets no upstream. Name the remote and branch, as in `git push origin <branch>`. Setting an upstream changes git's settings, which [ends a running watch](/docs/en/ship-command#keep-working-while-a-watch-runs) |
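
For a file listed after `Not in the commit:`, the commit and push can look like the following sketch. It assumes that the pull request's branch is checked out and that the remote is `origin`. The function name and the commit message are hypothetical:

```shell theme={null}
# Hypothetical helper: commit one file and push it without setting an upstream
push_left_out_file() {
  file=$1
  # Assumption: the checked-out branch is the pull request's branch
  branch=$(git symbolic-ref --short HEAD) || return 1
  # Commit only this file, then name the remote and branch instead of using -u
  git add -- "$file" &&
    git commit -m "Add $file" -- "$file" &&
    git push origin "$branch"
}
```

For example, run `push_left_out_file CLAUDE.md`. The push leaves out `-u` because that flag sets an upstream, which changes git's settings.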

## A custom /ship or /steward command stopped loading

You can see these messages when a custom skill or command uses a name that the built-in commands reserve, such as `ship`, `ship-local`, or `steward`:

| Message | What to do |
| :- | :- |
| `to use your /ship, turn ship-local off in skillOverrides`, or another line that starts `to use your /ship` or `to use your /steward` | Your custom skill or command didn't load. [Keep its name and turn off the built-in one](#keep-a-custom-%2Fship-or-%2Fsteward-without-renaming), or rename it and restart Claude Code |
| Before v2.1.346, `Not loaded: your /ship`, `Not loaded: a custom /ship`, or `Not loaded: custom /ship, /steward` | Rename the custom skill or command, then restart Claude Code |
| `Nothing started. A custom /ship isn't loaded`, or the same for `/steward` | To run the built-in command, type the same line again. To run the custom one, rename it, then restart Claude Code |

Leave a repository's `.claude/skills/steward/SKILL.md` as it is, because [PR Steward](/docs/en/pr-steward) and [the watch](/docs/en/ship-command#save-instructions-for-watches-in-a-repository) read it as instructions. That file doesn't cause these messages. If a message is about a custom `/steward`, look for another skill or command with that name.
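
One way to look for the skill or command behind these messages is to search by file name. This sketch assumes that skills are at `.claude/skills/<name>/SKILL.md` and commands at `.claude/commands/<name>.md`, in the project or in your home folder. It doesn't search other sources, such as plugins. The function name is hypothetical:

```shell theme={null}
# Hypothetical helper: $1 is the project folder, $2 is your home folder
find_reserved_names() {
  project=$1
  user_dir=$2
  for base in "$project/.claude" "$user_dir/.claude"; do
    for name in ship ship-local steward; do
      # Assumption: these are the locations of custom skills and commands
      for candidate in "$base/skills/$name/SKILL.md" "$base/commands/$name.md"; do
        # Skip the repository's watch instructions, which don't cause the messages
        if [ "$candidate" = "$project/.claude/skills/steward/SKILL.md" ]; then
          continue
        fi
        if [ -f "$candidate" ]; then
          echo "$candidate"
        fi
      done
    done
  done
}

# Run from the project's top folder
find_reserved_names "$PWD" "$HOME"
```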

### Keep a custom /ship or /steward without renaming

If you already have your own skill or command called `/ship` or `/steward` and don't want the built-in versions to override it, take these steps to turn the built-in versions off:

1. Remove any [`skillOverrides`](/docs/en/settings-reference#skilloverrides) entry that turns off your own command, such as `"ship": "off"`.

2. Turn off the built-in commands in one of these ways:

   * **Only `/ship`**: the built-in command's name in settings is `ship-local`. Set `"ship-local": "off"` under `skillOverrides` in a [settings file](/docs/en/settings#settings-files-and-who-they-affect). Requires Claude Code v2.1.333 or later
   * **Both `/ship` and `/steward`**: in Claude Code v2.1.331 or later, set the `CLAUDE_CODE_DISABLE_SHIP` environment variable. Add this [`env`](/docs/en/settings-reference#env) entry to your [user settings file](/docs/en/settings#settings-files-and-who-they-affect), or to a project's `.claude/settings.json` for everyone who starts sessions in its top folder:

     ```json theme={null}
     {
       "env": {
         "CLAUDE_CODE_DISABLE_SHIP": "1"
       }
     }
     ```

3. Restart Claude Code.
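
The following sketch checks a settings file against steps 1 and 2 and shows what the `ship-local` entry can look like. The function name and the sample file are hypothetical. It matches text instead of parsing JSON, so it assumes that each key and its value are on the same line:

```shell theme={null}
# Hypothetical helper: report the entries from steps 1 and 2 in the file $1
# Assumption: each key and its value are on the same line
check_ship_overrides() {
  if grep -Eq '"ship"[[:space:]]*:[[:space:]]*"off"' "$1"; then
    echo "step 1: remove the entry that turns off your own /ship"
  fi
  if grep -Eq '"ship-local"[[:space:]]*:[[:space:]]*"off"' "$1"; then
    echo "step 2: built-in /ship is off"
  fi
  if grep -Eq '"CLAUDE_CODE_DISABLE_SHIP"[[:space:]]*:[[:space:]]*"1"' "$1"; then
    echo "step 2: built-in /ship and /steward are off"
  fi
}

# Hypothetical sample settings file that turns off only the built-in /ship
sample=$(mktemp)
cat > "$sample" <<'EOF'
{
  "skillOverrides": {
    "ship-local": "off"
  }
}
EOF
check_ship_overrides "$sample"  # prints "step 2: built-in /ship is off"
rm -f "$sample"
```

To check a real file, pass its path, as in `check_ship_overrides .claude/settings.json`.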

To check that your command loaded, type `/` at the Claude Code prompt and look for its description or first line.

If your command is named `steward` and the repository has a `.claude/skills/steward/SKILL.md` file, check [which one runs](/docs/en/skills#resolve-skills-that-share-a-name).

## Related resources

* [`/ship` and `/steward`](/docs/en/ship-command): what the commands do, how to run them, and what limits Claude during a watch
* [Permission modes](/docs/en/permission-modes): auto mode and the other permission modes
* [Hooks](/docs/en/hooks): the `PreToolUse` and `PermissionRequest` hooks