# Extend Claude with skills
Source: https://code.claude.com/docs/en/skills

Create, manage, and share skills to extend Claude's capabilities in Claude Code. Includes custom commands and bundled skills.

Skills extend what Claude can do. Create a `SKILL.md` file with instructions, and Claude adds it to its toolkit. Claude uses skills when relevant, or you can invoke one directly with `/skill-name`.

Create a skill when you keep pasting the same instructions, checklist, or multi-step procedure into chat, or when a section of CLAUDE.md has grown into a procedure rather than a fact. Unlike CLAUDE.md content, a skill's body loads only when it's used, so long reference material costs almost nothing until you need it.

> [!NOTE]
>
> For built-in commands like `/help` and `/compact`, and bundled skills like `/debug` and `/code-review`, see the [commands reference](/docs/en/commands).
>
> **Custom commands have been merged into skills.** Your existing `.claude/commands/` files keep working, and Claude can invoke them without you typing the command. You can edit a command so Claude doesn't invoke it on its own, or convert it to a skill if it needs more than one file:
>
> * **Stop Claude from invoking a command on its own**: add [`disable-model-invocation: true`](#control-who-invokes-a-skill) to the command file's [frontmatter](#frontmatter-reference).
> * **Add [supporting files](#add-supporting-files) such as scripts**: convert the command to a skill. For example, move `.claude/commands/deploy.md` to `.claude/skills/deploy/SKILL.md`. The [folder name becomes the command](#how-a-skill-gets-its-command-name), so you still type `/deploy`.

Claude Code skills follow the [Agent Skills](https://agentskills.io) open standard, which works across multiple AI tools. Claude Code extends the standard with additional features like [invocation control](#control-who-invokes-a-skill), [subagent execution](#run-skills-in-a-subagent), and [dynamic context injection](#inject-dynamic-context). See [Using skill frontmatter outside Claude Code](#using-skill-frontmatter-outside-claude-code) for which frontmatter fields are part of the standard and which are Claude Code extensions.
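
The two command changes in the note above can be sketched in the shell. This minimal example reuses the `deploy` paths from the note and runs in a scratch directory. The command's one-line body is a hypothetical placeholder.

```bash
# Work in a scratch directory so no real project files change
cd "$(mktemp -d)"
mkdir -p .claude/commands

# Change 1: frontmatter that stops Claude from invoking the command on its own
# (the body line is a hypothetical placeholder)
cat > .claude/commands/deploy.md <<'EOF'
---
disable-model-invocation: true
---

Run the deploy steps for this project.
EOF

# Change 2: convert the command to a skill; the folder name keeps it at /deploy
mkdir -p .claude/skills/deploy
mv .claude/commands/deploy.md .claude/skills/deploy/SKILL.md
```

After the move, scripts and other supporting files can sit next to `SKILL.md` in `.claude/skills/deploy/`.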

## Bundled skills

Claude Code includes a set of bundled skills, such as `/doctor`, `/code-review`, `/batch`, `/debug`, `/loop`, and `/claude-api`. Bundled skills are prompt-based: they give Claude detailed instructions and let it orchestrate the work using its tools. Most built-in commands instead execute fixed logic directly.

You invoke a bundled skill by typing `/` followed by the skill name. Claude invokes some bundled skills automatically when relevant.

Most bundled skills are available in every session. A few depend on a specific feature: `/workflow-authoring`, for example, is available only when [dynamic workflows](/docs/en/workflows) are enabled.

To turn bundled skills off, use the [`disableBundledSkills`](/docs/en/settings-reference#disablebundledskills) setting.

> [!NOTE]
>
> The [`/doctor`](/docs/en/commands#all-commands) setup checkup stays typable when `disableBundledSkills` is on. To hide it, set the `DISABLE_DOCTOR_COMMAND` environment variable or a [`skillOverrides`](#override-skill-visibility-from-settings) entry of `"doctor": "off"`.

Bundled skills are listed alongside built-in commands in the [commands reference](/docs/en/commands), marked **Skill** in the Purpose column.
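
As a minimal sketch, the settings below turn bundled skills off and hide `/doctor` as well. The key names come from this section. The boolean value for `disableBundledSkills` and the object shape of `skillOverrides` are assumptions to confirm in the settings reference. The example writes to a scratch file rather than your real settings.

```bash
# Scratch file standing in for a settings.json
settings="$(mktemp -d)/settings.json"

# Assumption: disableBundledSkills takes a boolean and skillOverrides maps names to states
cat > "$settings" <<'EOF'
{
  "disableBundledSkills": true,
  "skillOverrides": {
    "doctor": "off"
  }
}
EOF

cat "$settings"
```

To apply this, merge the two keys into your existing settings file instead of overwriting it.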

### Check your setup with `/doctor`

Run `/doctor` at the Claude Code prompt for a setup checkup that diagnoses issues and can fix them. Claude reports its findings first and asks for confirmation before changing anything. The checkup covers these areas:

* **Installation health**: duplicate or leftover installs, `PATH` problems, unparseable settings files, and whether a newer version is available on your [release channel](/docs/en/setup#configure-release-channel)
* **Extensions**: unused skills, MCP servers, and plugins, weighed against their context cost, plus slow [hooks](/docs/en/hooks)
* **`CLAUDE.md` files**: local `CLAUDE.md` files that duplicate checked-in ones, checked-in [`CLAUDE.md` content Claude could derive from the codebase](/docs/en/memory#my-claude-md-is-too-large), and the remaining always-loaded guidance, which Claude offers to migrate into skills and nested `CLAUDE.md` files that load on demand
* **Permissions**: an offer to make [auto mode](/docs/en/permissions#permission-modes) your default permission mode and to [pre-approve](/docs/en/permissions) read-only commands that keep getting denied
* **Usage**: on a Pro, Max, Ultra, Team, or Enterprise plan, the [changes `/usage` recommends](/docs/en/costs#plan-usage-breakdown) to lower your plan usage, measured over the last 7 days. Claude proposes the changes it can make itself and reports the rest as advice, such as a command for you to run. The usage check requires Claude Code v2.1.305 or later, and `/doctor` leaves it out while [Remote Control](/docs/en/remote-control) is connected.

For read-only installation diagnostics without starting a session, run `claude doctor` in your terminal instead.

To audit your instructions rather than your setup, run `/doctor prompt-audit` at the Claude Code prompt. Instead of running the checkup, Claude [checks your `CLAUDE.md` files, skills, and other configuration](/docs/en/memory#audit-your-instruction-files) for outdated or conflicting instructions. The `prompt-audit` subcommand requires Claude Code v2.1.283 or later.

### Run and verify your app

Three bundled skills work together to launch your app and confirm changes against the running app instead of tests alone:

| Skill | Purpose |
| :- | :- |
| `/run` | Launch and drive your app to see a change working |
| `/verify` | Build and run your app to confirm a code change does what it should, without falling back to tests or type checks |
| `/run-skill-generator` | Teach `/run` and `/verify` how to build and launch your project |

`/run` and `/verify` work without setup. They infer the launch from your project type (CLI, server, TUI, browser-driven) and from what's in your README, `package.json`, or `Makefile`. That inference gets unreliable for projects that need anything beyond a standard launch: a database, an env file, a graphical session, a multi-step build.

`/run-skill-generator` records the recipe instead. It gets your app running from a clean environment, captures what worked (the install commands, the env vars, the launch script), and commits it as a per-project skill at `.claude/skills/run-<name>/`. After that, `/run`, `/verify`, and any other agent in the repo follow the recorded recipe instead of rediscovering it. Run `/run-skill-generator` once per project, and again if the build or launch process changes.
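
To show the kind of information a recipe holds, the sketch below writes one by hand. It is not the generator's actual output: the name `run-web`, the section headings, and the npm commands are all hypothetical, and only the `.claude/skills/run-<name>/` path comes from this page.

```bash
cd "$(mktemp -d)"

# "run-web" and every step below are hypothetical stand-ins for a real project
mkdir -p .claude/skills/run-web
cat > .claude/skills/run-web/SKILL.md <<'EOF'
---
description: Builds and launches the web app from a clean checkout.
---

## Install

Run `npm ci`.

## Environment

Copy `.env.example` to `.env` before the first launch.

## Launch

Run `npm run dev` and wait for the server to report that it's listening.
EOF
```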

`/verify` can also record its own recipe. When it has to build and drive your app without a recorded recipe, it writes what worked to `.claude/skills/verify/SKILL.md` at the repo root, or in the touched package directory in a monorepo, so later runs and other agents follow the same steps. At the repo root, the recorded skill replaces the bundled `/verify`.

Claude edits the recorded file only when it steered a run wrong, such as a command that failed or a missing step, so you can commit the file without per-session diffs.

### Run your checks before each commit

When a session starts with a skill named `verify` or `simplify` in place, Claude Code's commit instructions tell Claude to run it right before each commit, except for changes to docs or tests. This requires Claude Code v2.1.286 or later. Claude gets that instruction when these conditions hold at the start of the session:

* **Location**: the skill, or a `.claude/commands/` file with the same name, loads from the enterprise, personal, or project [location](#where-skills-live). Bundled skills, plugin skills, and skills from your claude.ai account don't count.
* **Invocation**: Claude can invoke the skill. If you've [stopped Claude from invoking it](#control-who-invokes-a-skill), for example with `disable-model-invocation: true`, Claude doesn't get the instruction.
* **Git instructions**: you haven't turned off [`includeGitInstructions`](/docs/en/settings-reference#includegitinstructions). Turning it off removes this instruction together with the rest of the built-in commit and PR instructions.
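
A minimal sketch of a skill that meets the first two conditions: it's named `verify`, lives in the project location, and leaves out `disable-model-invocation`. The description and the `make lint` and `make test` targets are hypothetical, so substitute your project's own checks.

```bash
cd "$(mktemp -d)"

# Project location, with one of the two recognized names
mkdir -p .claude/skills/verify

# No disable-model-invocation line, so Claude can invoke the skill
# (the make targets are hypothetical)
cat > .claude/skills/verify/SKILL.md <<'EOF'
---
description: Runs the project's checks. Use before committing code changes.
---

Run `make lint`, then `make test`. Report any failure and don't commit until it's fixed.
EOF
```

The conditions are checked at the start of the session, so start a new session after adding the file.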

### Work on Claude API projects

The bundled `/claude-api` skill loads [Claude API](https://platform.claude.com/docs/en/api/overview) and [Managed Agents](https://platform.claude.com/docs/en/managed-agents/overview) reference material for your project's language. Claude also activates it automatically when your code imports `anthropic` or `@anthropic-ai/sdk`.

To start one of the skill's workflows, type a subcommand after the skill name at the Claude Code prompt, for example `/claude-api migrate`. The table lists what each subcommand does and the earliest Claude Code version that includes it. `migrate` and `managed-agents-onboard` predate v2.1.221, the oldest version the table tracks.

| Subcommand | What it does | Minimum version |
| :- | :- | :- |
| `migrate` | Update your existing Claude API code to a newer model | Earlier than v2.1.221 |
| `upgrade` | Upgrade your project's Anthropic SDK to a new major version and update your code for its breaking changes | v2.1.236 or later |
| `api-version` | Update your Claude API code for a newer [API version](https://platform.claude.com/docs/en/api/versioning), then switch your requests to that version | v2.1.307 or later |
| `managed-agents-onboard` | Walk through creating a new Managed Agent | Earlier than v2.1.221 |
| `managed-agents-onboard <url>` | Build the Managed Agent that the page at the URL describes, such as a page in the [Managed Agents docs](https://platform.claude.com/docs/en/managed-agents/overview) | v2.1.290 or later |
| `managed-agents-onboard <quickstart-name>` | Build one of the Console's quickstart templates, such as `deep-researcher`. If you give one word that isn't a template name, Claude lists the valid names | v2.1.290 or later |
| `managed-agents-secure [<agent-id>]` | Read the settings of one Managed Agent and report where they match the [Secure your Managed Agents deployment](https://platform.claude.com/docs/en/managed-agents/secure-deployment) guide or differ from it. Requires the [`ant` CLI](https://platform.claude.com/docs/en/cli-sdks-libraries/cli/quickstart) | v2.1.304 or later |
| `prompt-audit` | Flag instructions written for older models in your prompts, skills, and tool descriptions and propose fixes as a diff | v2.1.221 or later |
| `harness-audit` | Flag context management and other agent harness code written for older models and propose fixes as a diff | v2.1.335 or later |
| `cost-optimize` | Profile where your project's Claude API spend goes and propose savings from options such as prompt caching, trimming unneeded input and output tokens, batch processing, effort, and model choice, one change at a time | v2.1.247 or later |
| `latency-optimize` | Find where the time goes in your existing Claude API code and propose changes that reduce how long people wait | v2.1.319 or later |
| `build-eval` | Build an eval set for your Claude-powered app | v2.1.259 or later |
| `hillclimb` | Iteratively improve your app against an existing eval | v2.1.259 or later |
| `preserved-thinking-migration` | Find the edits your integration makes to earlier turns, its system prompt, or its tool list that invalidate [preserved thinking](https://platform.claude.com/docs/en/build-with-claude/preserved-thinking) blocks, measure how much reasoning each one drops, and propose fixes one at a time, re-measuring after each change | v2.1.282 or later |
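
To check a version against the table, compare the two version numbers field by field. The helper `version_at_least` and the `installed` value below are hypothetical, and the sketch assumes your `sort` supports the `-V` version-sort flag.

```bash
# Hypothetical helper: succeeds when $1 is the same as or newer than $2
version_at_least() {
  [ "$(printf '%s\n%s\n' "$1" "$2" | sort -V | head -n 1)" = "$2" ]
}

installed="2.1.290"   # hypothetical value; use the version you have

if version_at_least "$installed" "2.1.259"; then
  echo "build-eval: available"
fi

if ! version_at_least "$installed" "2.1.335"; then
  echo "harness-audit: update needed"
fi
```

Version sort matters here because a plain string comparison would rank `2.1.99` above `2.1.221`. Run `claude --version` in your terminal to see which version you have.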

## Getting started

### Create your first skill

This example creates a skill that summarizes the uncommitted changes in your git repository and flags anything risky. It pulls the live diff into the prompt before Claude reads it, so the response is grounded in your actual working tree rather than what Claude can guess from open files. Claude loads the skill automatically when you ask about your changes, or you can invoke it directly with `/summarize-changes`.

**1. Create the skill directory**

Create a directory for the skill in your personal skills folder. Personal skills are available across all your projects.

```bash
mkdir -p ~/.claude/skills/summarize-changes
```

**2. Write SKILL.md**

Every skill needs a `SKILL.md` file with two parts: YAML frontmatter between `---` markers that tells Claude when to use the skill, and markdown content with the instructions Claude follows when the skill runs. The directory name, or the frontmatter `name` when you set one, becomes the command you type, and the `description` helps Claude decide when to load the skill automatically.

Save this to `~/.claude/skills/summarize-changes/SKILL.md`:

```yaml
---
description: Summarizes uncommitted changes and flags anything risky. Use when the user asks what changed, wants a commit message, or asks to review their diff.
---

## Current changes

!`git diff HEAD`

## Instructions

Summarize the changes above in two or three bullet points, then list any risks you notice such as missing error handling, hardcoded values, or tests that need updating. If the diff is empty, say there are no uncommitted changes.
```

The `` !`git diff HEAD` `` line uses [dynamic context injection](#inject-dynamic-context): Claude Code runs the command and replaces the line with its output before Claude sees the skill content, so the instructions arrive with the current diff already inlined.
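
A rough model of that substitution, not Claude Code's implementation: the hypothetical `expand_skill` function below replaces each line that consists only of an injected command with the command's output. It uses `echo` in place of `git diff HEAD` so it runs outside a repository, and it skips the permission checks Claude Code applies.

```bash
# Hypothetical helper: print a file, replacing !`command` lines with their output
expand_skill() {
  while IFS= read -r line; do
    case "$line" in
      '!`'*'`')
        cmd=${line#??}              # drop the leading ! and backtick
        cmd=${cmd%?}                # drop the trailing backtick
        sh -c "$cmd" < /dev/null    # keep the command from reading the file
        ;;
      *)
        printf '%s\n' "$line"
        ;;
    esac
  done < "$1"
}

skill="$(mktemp)"
cat > "$skill" <<'EOF'
## Current changes

!`echo "+a new line"`
EOF

expand_skill "$skill"
```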

**3. Test the skill**

Open a git project, make a small edit to any file, and start Claude Code by running `claude`. You can test the skill two ways.

**Let Claude invoke it automatically** by asking something that matches the description:

```text
What did I change?
```

**Or invoke it directly** with the skill name:

```text
/summarize-changes
```

Either way, Claude should respond with a short summary of your edit and a list of risks.

## Choose where skills load

Where you save a skill decides which sessions load it. Save it under your home directory to get it in every project, commit it to a repository to share it with everyone who works there, or distribute it through a plugin or managed settings to reach a whole team.

| Location | Path | Loads in |
| :- | :- | :- |
| Enterprise | `.claude/skills/<skill-name>/SKILL.md` in the [managed settings directory](/docs/en/managed-settings#delivery-mechanisms) | Every user's sessions on machines where your organization deploys it |
| Personal | `~/.claude/skills/<skill-name>/SKILL.md` | All your projects on this machine, but not [Cowork or cloud sessions](#skills-in-cowork-and-cloud-sessions) |
| Project | `.claude/skills/<skill-name>/SKILL.md` | Sessions in this repository. For a project's cloud threads, check [which threads load it](/docs/en/claude-projects#what-threads-pick-up-from-your-repositories). Commit it so your team gets it too |
| Nested | `<subdir>/.claude/skills/<skill-name>/SKILL.md` | Sessions started in or below `<subdir>`. A session started above it can load the skill once Claude works on files there. See [monorepos and subdirectories](#discovery-from-parent-and-nested-directories). For a project's cloud threads, check [which threads load it](/docs/en/claude-projects#what-threads-pick-up-from-your-repositories) |
| Additional directory | `.claude/skills/<skill-name>/SKILL.md` in a directory you pass with `--add-dir` | That session. See [directories outside the project](#skills-from-additional-directories) |
| Plugin | `<plugin>/skills/<skill-name>/SKILL.md` | Wherever the [plugin](/docs/en/plugins/overview) is enabled, as `/plugin-name:skill-name` |
| claude.ai account | Skills enabled for your claude.ai account | Cowork sessions, cloud sessions, and terminal sessions where you sign in with that account. See [Skills synced from claude.ai](#how-synced-skills-behave) |

Skill folders also follow these rules:

* **Symlinked folders**: a `<skill-name>` entry in the enterprise, personal, or project location can be a symlink to a directory elsewhere on disk. Claude Code reads `SKILL.md` from the target and loads the skill once even if several locations point at the same target. Plugin skills [handle symlinks differently](/docs/en/plugins/host-marketplace#share-files-within-a-marketplace-with-symlinks).
* **Reserved name `synced`**: don't name a skill folder `synced`, in any capitalization. Claude Code uses `~/.claude/skills/synced/` for [skills downloaded from claude.ai](#where-synced-skills-load) and skips any skill you author under that name in the enterprise, personal, and project locations.
* **Reserved name `anthropic-skills`**: outside a plugin, a skill folder or command file whose name is `anthropic-skills` or starts with `anthropic-skills:` doesn't load. See [Names reserved for synced skills](#names-reserved-for-synced-skills).
* **Characters in the name**: outside a plugin, a skill folder doesn't load when its name has a character such as a zero-width space or `<`. See [Characters a skill name can't hold](#characters-a-skill-name-cant-hold).
* **Command files**: a Markdown file in `.claude/commands/` is the older format and still works. It supports the same [frontmatter](#frontmatter-reference) except `name` and `paths`. To find the name you type to invoke it, see [How a skill gets its command name](#how-a-skill-gets-its-command-name). Prefer a skill for new work, since skills also support [supporting files](#add-supporting-files).
* **Skill folder as a plugin**: add a `.claude-plugin/plugin.json` to a personal or project skill folder and Claude Code can load it as a [plugin](/docs/en/plugins/loading#plugins-shared-through-a-repository) named `<name>@skills-dir` with its own agents, hooks, and MCP servers. In a project's `.claude/skills/`, this requires accepting the workspace trust dialog first, and in either location it requires that your administrator hasn't [blocked skills-directory plugins](/docs/en/plugins/loading#skills-directory-plugins-blocked-by-managed-settings).
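
The symlink and plugin rules above can be sketched as a folder layout. The names `release-notes` and `triage` are hypothetical, and the one-field `plugin.json` is an assumed minimum, so check the plugin documentation for the fields you need.

```bash
root="$(mktemp -d)"
skills="$root/project/.claude/skills"
mkdir -p "$skills"

# Symlinked folder: the skill lives elsewhere on disk (hypothetical name)
mkdir -p "$root/shared/release-notes"
printf '%s\n' '---' 'description: Drafts release notes.' '---' \
  > "$root/shared/release-notes/SKILL.md"
ln -s "$root/shared/release-notes" "$skills/release-notes"

# Skill folder as a plugin (hypothetical name, assumed minimal manifest)
mkdir -p "$skills/triage/.claude-plugin"
printf '%s\n' '---' 'description: Triages new issues.' '---' \
  > "$skills/triage/SKILL.md"
echo '{ "name": "triage" }' > "$skills/triage/.claude-plugin/plugin.json"
```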

### Load skills in monorepos and subdirectories

Claude Code loads project skills from `.claude/skills/` in the directory where you start it and in every parent directory up to the repository root, so starting in `packages/frontend/` still picks up skills defined at the root. When you [move the session with `/cd`](/docs/en/permissions#move-the-session-to-another-directory) on v2.1.246 or later, Claude Code adds the new directory's project skills.

In a session running in a linked [git worktree](/docs/en/worktrees) that you created with `--worktree` or `git worktree add`, Claude Code searches parent directories only up to the worktree root. On Claude Code v2.1.277 or later, when the worktree checkout has no `.claude/skills` directory at its root, Claude Code loads the main checkout's project skills instead. See [What worktrees share with the main checkout](/docs/en/worktrees#what-worktrees-share-with-the-main-checkout).
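
The upward search can be approximated with a short loop. This is a sketch rather than Claude Code's own logic: `list_project_skill_dirs` is a hypothetical helper, it assumes a `.git` entry marks the root, and it leaves out the fallback to the main checkout.

```bash
# Hypothetical helper: print each .claude/skills directory from $1 up to the root
list_project_skill_dirs() {
  dir=$(cd "$1" && pwd)
  while :; do
    if [ -d "$dir/.claude/skills" ]; then
      echo "$dir/.claude/skills"
    fi
    # -e matches a .git directory and also the .git file in a linked worktree
    if [ -e "$dir/.git" ] || [ "$dir" = "/" ]; then
      break
    fi
    dir=$(dirname "$dir")
  done
}

# A mock monorepo with skills at the root and in one package
repo="$(mktemp -d)"
mkdir -p "$repo/.git" "$repo/.claude/skills" "$repo/packages/frontend/.claude/skills"

list_project_skill_dirs "$repo/packages/frontend"
```

Starting in `packages/frontend/` finds both directories, while starting at the root finds only the root one.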

Skills in a `.claude/skills/` directory below where you started don't load at startup. They load the first time Claude reads or edits a file in that subdirectory and stay available for the rest of the session. Until then they don't appear in the `/` menu and you can't invoke them by name. To load them sooner, run `/add-dir` with the subdirectory's path, which requires Claude Code v2.1.257 or later. For a worktree session that you start from the desktop app, see [What worktrees share with the main checkout](/docs/en/worktrees#what-worktrees-share-with-the-main-checkout).

> [!NOTE]
>
> While the [sandbox](/docs/en/sandboxing) is on, and until you restart after turning it off, nested skills don't load when Claude works on files in their subdirectory. To use them, start Claude Code in the subdirectory or run `/cd` with its path.

If you see `that repository isn't trusted yet`, Claude Code skipped the skills in another git repository, such as a submodule or a clone inside your project. To use them, [trust that repository](/docs/en/permissions#how-workspace-trust-works) separately from your project.

#### Run a same-named skill from a subdirectory

When a nested skill's directory name matches another skill's name, both stay available. With a `deploy` skill at the repository root and another in `apps/web/.claude/skills/`:

* `/deploy` runs the root skill. Claude Code also lists the directory-qualified variants for Claude, with an instruction to invoke the one whose directory holds the files it's working on, so the nested skill still applies to work in `apps/web/`.
* `/apps/web:deploy` runs the nested skill on its own. Its description names the directory it applies to.
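
A minimal sketch of that layout, built in a scratch directory. The paths match the example above, and the two descriptions are hypothetical.

```bash
cd "$(mktemp -d)"
mkdir -p .claude/skills/deploy apps/web/.claude/skills/deploy

# Runs as /deploy (hypothetical description)
printf '%s\n' '---' 'description: Deploys the whole repository.' '---' \
  > .claude/skills/deploy/SKILL.md

# Runs as /apps/web:deploy (hypothetical description)
printf '%s\n' '---' 'description: Deploys the web app.' '---' \
  > apps/web/.claude/skills/deploy/SKILL.md

find . -name SKILL.md
```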

### Load skills from a directory outside the project

When you add a directory with `--add-dir` or `/add-dir`, Claude Code loads the skills in that directory's `.claude/skills/`, along with its `.claude/commands/` and `.claude/agents/`. Directories the Agent SDK adds through [`additionalDirectories`](/docs/en/agent-sdk/typescript#options) in TypeScript or [`add_dirs`](/docs/en/agent-sdk/python#claudeagentoptions) in Python load the same way, because the SDK passes them as `--add-dir`. If you list a directory under `permissions.additionalDirectories` instead, see [how to load its skills](/docs/en/permissions#load-skills-from-a-listed-directory).

Claude Code watches `.claude/skills/` in a directory you pass with `--add-dir` at launch, as [Edit a skill during a session](#live-change-detection) describes. It doesn't watch the added directory's `.claude/commands/` or `.claude/agents/`, so restart the session after changing a file there.

These loads depend on the `project` [setting source](/docs/en/agent-sdk/claude-code-features#control-filesystem-settings-with-settingsources), which is on by default. A [`strictPluginOnlyCustomization`](/docs/en/settings-reference#strictpluginonlycustomization) policy, [bare mode](/docs/en/headless#start-faster-with-bare-mode), and [`--safe-mode`](/docs/en/cli-reference#cli-flags) each restrict them further, as those pages describe. See [Additional directories grant file access, not configuration](/docs/en/permissions#additional-directories-grant-file-access-not-configuration) for the full table of what an added directory loads, including `CLAUDE.md` and plugin settings.

#### Run a same-named skill from an added directory

An added directory's skill gets a prefix when its folder name clashes with an enterprise, personal, or project skill, or with a skill in a directory added earlier. To run it, type `/<prefix>:<skill-name>` at the Claude Code prompt. The `/` menu lists the skill under its prefixed name, and [How a skill gets its command name](#how-a-skill-gets-its-command-name) describes where the prefix comes from. Prefixed names require Claude Code v2.1.309 or later.

For example, with `--add-dir ../cli` and a `verify` skill in both your project and `../cli`:

* `/verify` runs your project's skill
* `/cli:verify` runs the skill from `../cli`
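
To reproduce the clash, a sketch like the following sets up two sibling directories. The project name `app` and both descriptions are hypothetical.

```bash
cd "$(mktemp -d)"
mkdir -p app/.claude/skills/verify cli/.claude/skills/verify

# The project's skill keeps /verify ("app" is a hypothetical project name)
printf '%s\n' '---' 'description: Verifies the app.' '---' \
  > app/.claude/skills/verify/SKILL.md

# The added directory's skill runs as /cli:verify
printf '%s\n' '---' 'description: Verifies the CLI.' '---' \
  > cli/.claude/skills/verify/SKILL.md

cd app
```

From `app`, start Claude Code with `claude --add-dir ../cli` and open the `/` menu to see both names.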

### Resolve skills that share a name

When two skills share a directory or file name, where each one came from decides which one `/name` runs. For a name set by the frontmatter `name` field, see [How a skill gets its command name](#how-a-skill-gets-its-command-name).

| Same name in | Which one runs |
| :- | :- |
| Two of enterprise, personal, and project | Enterprise over personal, and personal over project. With `deploy` in both `~/.claude/skills/` and the project's `.claude/skills/`, `/deploy` runs the personal one |
| Any of those locations and a [bundled skill](#bundled-skills) | Your skill, unless Claude Code reserves the name. A project `doctor` skill replaces `/doctor`, and the alias `/checkup` still runs the bundled skill. To confirm yours loaded in a local terminal session, look for it in `/skills`, which omits bundled skills |
| Any of those locations and a [built-in command](/docs/en/commands) | In a local terminal session, your skill can replace the built-in command, but not its aliases. A project `usage` skill replaces `/usage`, and the built-in alias `/cost` still runs the built-in command |
| A skill and a file in `.claude/commands/` | The skill |
| A skill or command of yours named `ship`, `ship-local`, or `steward` | Where `/ship` is available, the bundled `/ship` or `/steward`. Claude Code [doesn't load yours](/docs/en/ship-command-troubleshooting#a-custom-%2Fship-or-%2Fsteward-command-stopped-loading) |
| A project-root skill and a nested skill | Both load. See [monorepos and subdirectories](#discovery-from-parent-and-nested-directories) |
| An enterprise, personal, or project skill and a skill in an [added directory outside the project](#skills-from-additional-directories) | The enterprise, personal, or project skill, while the added directory's skill runs under a prefixed name. See [run a same-named skill from an added directory](#run-a-same-named-skill-from-an-added-directory) |
| Two [added directories](#skills-from-additional-directories) outside the project | The skill from the directory added first, in `--add-dir` or `/add-dir` order. The other runs under a [prefixed name](#run-a-same-named-skill-from-an-added-directory) |
| A plugin skill and a skill at any of the locations above | Both load, because plugin skills are namespaced as `/plugin-name:skill-name` |
| Any of the above and a skill [synced from your claude.ai account](#how-synced-skills-behave) | See [When a synced skill name matches another command](#when-a-synced-skill-name-matches-another-command) |
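
Two rows of the table, the location order and a skill winning over a command file, amount to a first-match lookup. The sketch below models only those rows. `resolve_skill` is a hypothetical helper, and the scratch directories stand in for the real enterprise, personal, and project locations.

```bash
root="$(mktemp -d)"

# Hypothetical helper: print the file that /name would run under these two rules
resolve_skill() {
  for level in enterprise personal project; do
    if [ -f "$root/$level/skills/$1/SKILL.md" ]; then
      echo "$level/skills/$1/SKILL.md"
      return 0
    fi
  done
  # A command file applies only when no skill has the name
  if [ -f "$root/project/commands/$1.md" ]; then
    echo "project/commands/$1.md"
    return 0
  fi
  return 1
}

# deploy exists as a personal skill, a project skill, and a project command
mkdir -p "$root/personal/skills/deploy" "$root/project/skills/deploy" "$root/project/commands"
touch "$root/personal/skills/deploy/SKILL.md" \
      "$root/project/skills/deploy/SKILL.md" \
      "$root/project/commands/deploy.md"

resolve_skill deploy   # prints personal/skills/deploy/SKILL.md
```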

### Use skills in Cowork and cloud sessions

[Cowork](https://claude.com/product/cowork) sessions and [cloud sessions](/docs/en/cloud-environments#what-carries-over-from-your-setup), including [cloud scheduled tasks](/docs/en/routines), don't read `~/.claude/skills/` on your machine. Both interactive and scheduled Cowork sessions load the skills enabled for your claude.ai account, synced at session start. Manage those skills at [claude.ai/customize/skills/yours](https://claude.ai/customize/skills/yours).

If a skill exists only in `~/.claude/skills/` on your machine, Claude Code reports that the skill was not found when a [cloud scheduled task](/docs/en/routines) invokes it. This happens because each run starts as a fresh cloud session. You can make a personal skill available in these sessions through your claude.ai account or the repository:

* For Cowork sessions, cloud sessions, and cloud threads in a [project](/docs/en/claude-projects#what-threads-pick-up-from-your-repositories), enable the skill for your claude.ai account. [Some sessions in a self-hosted environment](/docs/en/self-hosted-environments-configuration#how-each-session’s-config-is-assembled) don't load your account's skills.
* For cloud sessions, you can instead commit the skill to the repository's `.claude/skills/`. For a project, check [which threads load it](/docs/en/claude-projects#what-threads-pick-up-from-your-repositories). Plugins enabled only in your user settings [don't load in cloud sessions](/docs/en/cloud-environments#what-carries-over-from-your-setup).
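
The repository option comes down to copying the skill folder and committing it. This sketch uses scratch directories in place of your home directory and repository, and reuses the `summarize-changes` name from earlier on this page with a shortened, hypothetical description.

```bash
# Stand-ins for your home directory and a repository checkout
home="$(mktemp -d)"
repo="$(mktemp -d)"

mkdir -p "$home/.claude/skills/summarize-changes"
printf '%s\n' '---' 'description: Summarizes uncommitted changes.' '---' \
  > "$home/.claude/skills/summarize-changes/SKILL.md"

# Copy the whole folder so supporting files come along
mkdir -p "$repo/.claude/skills"
cp -R "$home/.claude/skills/summarize-changes" "$repo/.claude/skills/"
```

In a real repository, follow the copy with `git add .claude/skills/summarize-changes`, a commit, and a push so the next cloud session checks it out.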

[Desktop scheduled tasks](/docs/en/desktop-scheduled-tasks) run locally on your machine, so they do load `~/.claude/skills/`.

### Skills synced from claude.ai

This section applies to you if you use Cowork or cloud sessions, or sign in to Claude Code in your terminal with a claude.ai account. In those sessions, Claude Code loads the skills enabled for your claude.ai account, with no setup on your part, as [Where synced skills load](#where-synced-skills-load) describes. Those skills include the ones you create or turn on in your claude.ai settings, skills your organization provides there, and Anthropic's built-in skills such as `pdf` and `xlsx`.

Claude Code downloads a synced skill from your account rather than reading a file you wrote on the machine where the session runs, so it applies rules to synced skills that don't apply to the skills you store in the [skills locations](#where-skills-live).

#### Where synced skills load

How you get the skills enabled for your claude.ai account depends on the session:

* **Cowork and cloud sessions**: Claude Code loads the skills. See [Use skills in Cowork and cloud sessions](#skills-in-cowork-and-cloud-sessions) for how to choose which skills those sessions get.
* **Terminal sessions**: Claude Code syncs the skills in sessions where you sign in with your claude.ai account. When the session starts, Claude Code downloads your account's skills in the background. Syncing in terminal sessions requires Claude Code v2.1.273 or later.

A short [non-interactive](/docs/en/headless) run can finish before a newly added skill downloads, in which case a later session downloads it. On a machine that hasn't synced your skills before, set [`CLAUDE_CODE_SYNC_SKILLS`](/docs/en/env-vars#variables) to `1` to make the run wait for the skill list before it answers the prompt.
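
One way to set the variable for a single run is a small wrapper. The function name `run_synced` is hypothetical, and the sketch assumes you start non-interactive runs with `claude -p`.

```bash
# Hypothetical wrapper: the variable applies to this one run only
run_synced() {
  CLAUDE_CODE_SYNC_SKILLS=1 claude -p "$1"
}
```

Call it with a prompt, for example `run_synced "Summarize report.pdf"`. Setting the variable inline avoids changing how your other sessions start.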

To sync skills without [`CLAUDE_CODE_SYNC_SKILLS`](/docs/en/env-vars#variables), a terminal session needs both of these:

* A `/login` sign-in with your claude.ai account.
* [Feature-flag fetching](/docs/en/env-vars#features-that-need-feature-flag-fetching). `DISABLE_TELEMETRY` and `DO_NOT_TRACK` turn fetching off, but if you set only those, you can still sync on v2.1.341 or later. You can't sync if you also point `ANTHROPIC_BASE_URL` at a host other than Anthropic's.

Without `CLAUDE_CODE_SYNC_SKILLS`, a terminal session doesn't sync skills when a [profile or federation credential](/docs/en/authentication#anthropic-profiles-and-federation-credentials) ranks above your login, or when you set `ANTHROPIC_AUTH_TOKEN`, `CLAUDE_CODE_OAUTH_TOKEN`, or `apiKeyHelper`.

Terminal sessions that don't sync, with or without `CLAUDE_CODE_SYNC_SKILLS`, include:

* A session with only `CLAUDE_CODE_OAUTH_TOKEN` and no account in `~/.claude.json`, or with no claude.ai credential, such as one with only an API key
* A [Claude apps gateway](/docs/en/claude-apps-gateway) session, one on a [third-party provider](/docs/en/third-party-integrations) such as Amazon Bedrock, or one where you set `CLAUDE_CODE_DISABLE_NONESSENTIAL_TRAFFIC`
* A session in [bare mode](/docs/en/headless#start-faster-with-bare-mode) or one you start with `--safe-mode`
* A session where managed settings [lock skills to plugin sources](/docs/en/settings-reference#strictpluginonlycustomization-skills), or one you start with a [`--setting-sources`](/docs/en/cli-reference#cli-flags) list that omits `user`
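
A few of these conditions depend only on environment variables, so you can check them before you start a session. The hypothetical `sync_blockers` helper below covers just three variables and counts `CLAUDE_CODE_SYNC_SKILLS` as set when its value is `1`. It doesn't look at settings, credentials, providers, or command-line flags, so empty output doesn't guarantee a sync.

```bash
# Hypothetical helper: print environment variables that would block skill sync
sync_blockers() {
  # Blocks sync with or without CLAUDE_CODE_SYNC_SKILLS
  if [ -n "${CLAUDE_CODE_DISABLE_NONESSENTIAL_TRAFFIC:-}" ]; then
    echo "CLAUDE_CODE_DISABLE_NONESSENTIAL_TRAFFIC"
  fi
  # Checked here only when CLAUDE_CODE_SYNC_SKILLS isn't set to 1
  if [ "${CLAUDE_CODE_SYNC_SKILLS:-}" != "1" ]; then
    if [ -n "${ANTHROPIC_AUTH_TOKEN:-}" ]; then
      echo "ANTHROPIC_AUTH_TOKEN"
    fi
    if [ -n "${CLAUDE_CODE_OAUTH_TOKEN:-}" ]; then
      echo "CLAUDE_CODE_OAUTH_TOKEN"
    fi
  fi
}

sync_blockers
```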

If you sign in with `/login` during a session, restart Claude Code to start syncing.

Claude Code downloads synced skills and never uploads them. If you or Claude edit a file under `~/.claude/skills/synced/`, the change isn't saved to your claude.ai account, and a later sync can overwrite or remove it. To change a synced skill, update it on claude.ai; the next sync downloads the new version.

To see which skills synced, run `/skills`. The menu lists them under `claude.ai sync`.

Some of Anthropic's skills, such as `pdf` and `xlsx`, always sync. For the rest, turn a skill on or off in your skills settings on claude.ai to change whether it syncs.

#### Turn off skill sync

To stop downloading your claude.ai skills in a machine's terminal sessions, set [`syncClaudeAiSkills`](/docs/en/settings-reference#syncclaudeaiskills) to `false` in your user settings. An organization can set the same key in [managed settings](/docs/en/managed-settings).
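
A minimal sketch of that setting, assuming it's a top-level key. The example writes to a scratch file, so add the key to your existing user settings rather than replacing them.

```bash
# Scratch file standing in for your user settings
settings="$(mktemp -d)/settings.json"

# Assumption: the key sits at the top level of the file
cat > "$settings" <<'EOF'
{
  "syncClaudeAiSkills": false
}
EOF

cat "$settings"
```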

To stop syncing for everyone, an organization can turn off the **Plugins and skills** setting on claude.ai. The downloaded skills then stop loading and move to a [`.trash/` folder](/docs/en/claude-directory#cleaned-up-automatically), where you can recover the files until Claude Code deletes them.

#### When a synced skill name matches another command

To run a skill synced from claude.ai that has the same name as another command, type `/` followed by the skill's full name, such as `/anthropic-skills:pdf` for Anthropic's `pdf` skill. To find the full name, open `/skills` in your terminal and look at the skill's row labeled `claude.ai sync`.

If you type the shared name, `/<name>`, in your terminal, commands such as these run instead of the synced skill:

* A built-in command or a [bundled skill](#bundled-skills)
* A skill at any [local level](#where-skills-live) or a file in `.claude/commands/`

Claude Code labels synced skills so you can tell where they came from. The `/skills` menu and `/context` group synced skills under `claude.ai sync`, and the `/` command menu marks them as coming from claude.ai.

A name that differs only by a look-alike letter from another alphabet, such as a Cyrillic `а` in place of a Latin `a`, counts as a different name. Use the `claude.ai sync` label to tell the two apart.

#### Names reserved for synced skills

Claude Code reserves the name `anthropic-skills`, and names that start with `anthropic-skills:`, for skills synced from your claude.ai account. A skill, custom command, or [saved workflow](/docs/en/workflows#save-the-workflow-for-reuse) that uses one of these names outside a plugin doesn't load. A [startup notice](/docs/en/errors#a-skill-command-or-workflow-wasnt-loaded-because-its-name-is-reserved) names the first item to rename or edit.
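
As a minimal sketch of a rename, the hypothetical personal skill below avoids the reserved prefix. It assumes the conflict came from the frontmatter `name`; if the directory carries the reserved name, you would rename the directory as well. The name `team-pdf` is illustrative.

```yaml theme={null}
---
# Hypothetical skill. A name such as anthropic-skills:pdf is reserved,
# so this skill uses a name outside that prefix.
name: team-pdf
description: Fill in the team's PDF report template
---

Fill in the report template with the details the user provides.
```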

#### How Claude Code handles the frontmatter of a synced skill

Claude Code applies two rules to a synced skill's frontmatter:

* The skill's [`allowed-tools` field](#pre-approve-tools-for-a-skill) applies in terminal, VS Code, and Agent SDK sessions on your machine. If your organization turns on the `allowManagedPermissionRulesOnly` setting, the field [doesn't apply](#when-only-managed-permission-rules-apply).
* Claude Code sanitizes the display text the skill supplies, such as its description. It removes control characters, and in text that reaches Claude, such as the description, it also escapes angle brackets so the text can't imitate Claude Code's internal formatting. This sanitization requires Claude Code v2.1.228 or later.

#### How Claude Code handles the body of a synced skill

What Claude Code does with a synced skill's body depends on where the session runs:

* In a cloud session, [`!` commands](#inject-dynamic-context) can run under the usual [permission checks](#permission-checks-on-injected-commands).
* In a Cowork session on your desktop, the body keeps the behavior a local skill has, except that Claude Code replaces every `!` command line with the [`disableSkillShellExecution` placeholder](#inject-dynamic-context), as it does for every skill you supply there.
* In a terminal or VS Code session, [`!` commands](#inject-dynamic-context) can run under the usual [permission checks](#permission-checks-on-injected-commands). To stop them, turn on the [`disableSkillShellExecution`](/docs/en/settings-reference#disableskillshellexecution) setting, which also stops `!` commands in your own skills and in plugins.

In a terminal or VS Code session, a synced skill's `!` lines, `@` file references, and `${CLAUDE_PROJECT_DIR}` and `${CLAUDE_SESSION_ID}` placeholders can also reach Claude as literal text.
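
Because a `!` line can run, become a placeholder, or arrive as literal text depending on the session, one option is to give Claude a fallback. This minimal sketch assumes the session runs in a Git repository; the skill name and wording are hypothetical.

```yaml theme={null}
---
# Hypothetical skill; assumes the working directory is a Git repository.
name: summarize-changes
description: Summarize uncommitted changes in the current repository
---

Changed files: !`git status --short`

If the line above shows a command or a placeholder instead of command output,
run `git status --short` yourself first. Then summarize the changes.
```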

### Skills from MCP servers

[MCP servers can provide skills](/docs/en/mcp#use-skills-from-mcp-servers). Using them requires Claude Code v2.1.331 or later. Skills from [claude.ai connectors](/docs/en/mcp#use-mcp-servers-from-claude-ai) require v2.1.347 or later. Claude reads a skill's supporting files from the server as [MCP resources](/docs/en/mcp#use-mcp-resources). For prompts and rules, see [Approvals for MCP skills](/docs/en/mcp#approvals-for-mcp-skills).

#### Features Claude Code ignores in MCP skills

Because the server supplies the content, you can't use these features of [local skills](#where-skills-live) in an MCP skill:

* **Frontmatter fields**: `allowed-tools`, `disallowed-tools`, `hooks`, `model`, `effort`, `context`, `agent`, `background`, `shell`, `paths`, and `metadata`
* [`!` commands](#inject-dynamic-context)
* `@` file references
* `${CLAUDE_PROJECT_DIR}` and `${CLAUDE_SESSION_ID}` substitution
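
A skill written for delivery through an MCP server might therefore look like this minimal sketch. It uses only `name` and `description`, and it asks Claude to gather context itself instead of relying on `!` commands or `@` references. The skill name and the `CHANGELOG.md` file are hypothetical.

```yaml theme={null}
---
# Hypothetical skill; uses none of the fields ignored in MCP skills.
# Assumes the project keeps a CHANGELOG.md file.
name: release-notes
description: Draft release notes from the project's changelog
---

1. Read `CHANGELOG.md` in the project.
2. Group the unreleased entries into features, fixes, and breaking changes.
3. Draft the release notes from those groups.
```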

### Edit a skill during a session

Claude Code watches skill directories for file changes, except in [bare mode](/docs/en/headless#start-faster-with-bare-mode). When you add, edit, or remove a skill under `~/.claude/skills/`, the project `.claude/skills/`, or a `.claude/skills/` inside an `--add-dir` directory, Claude Code picks up the change within the current session.

If a new skill doesn't appear, run [`/reload-skills`](/docs/en/commands#all-commands).

> [!NOTE]
>
> Live change detection covers `SKILL.md` text. For a skill folder that is also a [plugin](/docs/en/plugins/loading#plugins-shared-through-a-repository), changes to `.mcp.json`, `agents/`, and `output-styles/` need `/reload-plugins` to take effect. Changes to `hooks/` need it too, except a [mod](/docs/en/plugins/mods/overview)'s module file when it [reloads on its own](/docs/en/env-vars).

### Remove a skill

How you remove a skill depends on where it came from:

* **Personal or project skill**: delete the skill's directory, `~/.claude/skills/<skill-name>/` or `.claude/skills/<skill-name>/`. Claude Code [drops it from `/skills` in the current session](#live-change-detection); content Claude Code already loaded from it follows the [skill content lifecycle](#skill-content-lifecycle).
* **Enterprise skill**: an administrator deletes the skill's directory from `.claude/skills/` inside the [managed settings directory](/docs/en/managed-settings#delivery-mechanisms), for example `/etc/claude-code/.claude/skills/<skill-name>/` on Linux.
* **Plugin skill**: disable or uninstall the plugin that provides it, from the `/plugin` menu or with `/plugin uninstall <plugin-name>@<marketplace-name>`. Claude Code unloads the plugin's skills when [the change applies](/docs/en/plugins/cli-reference#reload-plugins) or when you restart.
* **Skill synced from claude.ai**: turn the skill off for your claude.ai account, in the same place you [enabled it](#skills-in-cowork-and-cloud-sessions). In your terminal, restart Claude Code and run `/skills` to check that the skill is gone. If the skill is still listed, wait 10 minutes and restart again. If you delete the skill's files manually instead, the next sync downloads them again while the skill stays enabled on claude.ai.
* **Bundled skill**: set [`disableBundledSkills`](#bundled-skills) to `true` to turn off bundled skills, or set one skill to `"off"` in [`skillOverrides`](#override-skill-visibility-from-settings) to hide it.

To keep a personal or project skill but stop Claude from invoking it on its own, set [`disable-model-invocation: true`](#control-who-invokes-a-skill) in its frontmatter. If you don't want to edit the file, set the skill to `"user-invocable-only"` in [`skillOverrides`](#override-skill-visibility-from-settings) instead.

## Configure skills

You configure a skill through the YAML frontmatter at the top of `SKILL.md` and the Markdown content that follows it.

### Types of skill content

Skill files can contain any instructions, but how you plan to invoke a skill should guide what you include:

**Reference content** adds knowledge Claude applies to your current work, such as conventions, patterns, style guides, and domain knowledge. This content runs inline so Claude can use it alongside your conversation context.

```yaml theme={null}
---
name: api-conventions
description: API design patterns for this codebase
---

When writing API endpoints:
- Use RESTful naming conventions
- Return consistent error formats
- Include request validation
```

**Task content** gives Claude step-by-step instructions for a specific action, like deployments, commits, or code generation. You often want to invoke these actions directly with `/skill-name` rather than let Claude decide when to run them. Add `disable-model-invocation: true` to prevent Claude from triggering the skill automatically. The example below also adds `context: fork`, which runs the skill in its own subagent context; see [Run skills in a subagent](#run-skills-in-a-subagent).

```yaml theme={null}
---
name: deploy
description: Deploy the application to production
context: fork
disable-model-invocation: true
---

Deploy the application:
1. Run the test suite
2. Build the application
3. Push to the deployment target
```

Keep the body itself concise. Once a skill loads, its content [stays in context across turns](#skill-content-lifecycle), so every line is a recurring token cost. State what to do rather than narrating how or why, and apply the same conciseness test you would for [CLAUDE.md content](/docs/en/best-practices#keep-claude-md-short).

### Frontmatter reference

Configure a skill with YAML [frontmatter](/docs/en/glossary#frontmatter) between `---` markers at the top of `SKILL.md`, and write the skill's instructions as Markdown after the closing `---`. Field names use lowercase words separated by hyphens, except `when_to_use`. A [command file](#where-skills-live) in `.claude/commands/` accepts the same fields except `name` and `paths`. This example sets four fields:

```yaml theme={null}
---
name: my-skill
description: What this skill does
disable-model-invocation: true
allowed-tools: Read Grep
---

Your skill instructions here...
```

All fields are optional. The only recommended field is `description`, which tells Claude when to use the skill. A field name must match the table exactly, hyphens included: Claude Code ignores a field it doesn't recognize without reporting an error. Boolean fields accept `yes`, `no`, `on`, `off`, `1`, and `0` in any letter case, in addition to `true` and `false`.

Put the opening `---` on the file's first line. Otherwise Claude Code treats the whole file, `---` markers included, as skill content. If the YAML between the markers is invalid, the skill can still load, but without the limits its fields set, such as `disable-model-invocation`. See [Skill not triggering](#skill-not-triggering).
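
A common source of invalid YAML is an unquoted value that contains a colon followed by a space, which strict YAML parsers reject. This minimal sketch quotes such a value so the `disable-model-invocation` limit parses with it. The skill name and description are hypothetical.

```yaml theme={null}
---
# Hypothetical skill. The description is quoted because it contains ": ".
name: rotate-keys
description: "Security task: rotate the staging API keys"
disable-model-invocation: true
---

Rotate the staging API keys and report which services were updated.
```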

| Field | Required | Description |
| :- | :- | :- |
| `name` | No | Command name shown in the `/` menu. Defaults to the directory name. See [How a skill gets its command name](#how-a-skill-gets-its-command-name) for how the field interacts with the name you type to invoke the skill. |
| `description` | Recommended | What the skill does and when to use it. Claude uses this to decide when to apply the skill. If you omit it, Claude Code uses the first non-empty line of the Markdown content. Put the key use case first: the combined `description` and `when_to_use` text is truncated at 1,536 characters in the skill listing to reduce context usage. Angle brackets in the text [show as `&lt;` and `&gt;`](#angle-brackets-in-a-skill-description). |
| `when_to_use` | No | Additional context for when Claude should invoke the skill, such as trigger phrases or example requests. Appended to `description` in the skill listing and counts toward the 1,536-character cap. |
| `argument-hint` | No | Hint shown during autocomplete to indicate expected arguments. Example: `[issue-number]` or `[filename] [format]`. |
| `arguments` | No | Named positional arguments for [`$name` substitution](#available-string-substitutions) in the skill content. Accepts a space-separated string or a YAML list. Names map to argument positions in order. |
| `disable-model-invocation` | No | Set to `true` to prevent Claude from automatically loading this skill. Use for workflows you want to trigger manually with `/name`. Also prevents the skill from being [preloaded into subagents](/docs/en/sub-agents#preload-skills-into-subagents) and from running when a [session-scoped scheduled task](/docs/en/scheduled-tasks) fires with the skill as its prompt. Default: `false`. |
| `user-invocable` | No | Set to `false` when only Claude should invoke the skill: Claude Code hides it from the `/` menu and doesn't run it when you type `/name`. Use for background knowledge users shouldn't invoke directly. Default: `true`. |
| `allowed-tools` | No | Tools Claude can temporarily use without asking permission once this skill is invoked. Accepts a space- or comma-separated string, or a YAML list. See [Pre-approve tools for a skill](#pre-approve-tools-for-a-skill). |
| `disallowed-tools` | No | Tools whose calls Claude Code denies while this skill is active, such as the `AskUserQuestion` tool for a background loop. Accepts a space- or comma-separated string, or a YAML list. Without `context: fork`, the restriction applies to calls Claude makes after you or Claude invoke the skill, for the rest of that [turn](/docs/en/glossary#turn). Like deny rules, the field can't block the [`EndConversation`](/docs/en/tools-reference#endconversation-tool-behavior) tool while any other tool remains. |
| `model` | No | Model for the turn when you [run this skill with `/name`](#where-you-write-the-skills-name). Accepts [`/model`](/docs/en/model-config) values, or `inherit` for the active model. When Claude runs the skill, the session keeps its model. The same can happen in plan mode, in [auto mode](/docs/en/permission-modes#eliminate-prompts-with-auto-mode), or under [model restrictions](/docs/en/model-config#restrict-model-selection). With `context: fork`, the value is the forked subagent's [per-invocation model](/docs/en/sub-agents#choose-a-model). |
| `effort` | No | [Effort level](/docs/en/model-config#adjust-effort-level) for the rest of the current turn. Overrides the session effort level, but not the [`CLAUDE_CODE_EFFORT_LEVEL`](/docs/en/env-vars#variables) environment variable. With `context: fork`, the value sets the forked subagent's effort level instead. For a fork on another model, see [Effort level of subagents and teammates](/docs/en/model-config#effort-level-of-subagents-and-teammates). Options: `low`, `medium`, `high`, `xhigh`, `max`; available levels depend on the model. |
| `context` | No | Set to `fork` to run in a forked subagent context. See [Run skills in a subagent](#run-skills-in-a-subagent). |
| `agent` | No | Which subagent type to use when `context: fork` is set. |
| `background` | No | Only applies with `context: fork`. Set to `false` to wait for the forked subagent's result in the turn that invoked the skill, instead of [running it in the background](#run-skills-in-a-subagent). Default: `true`. |
| `hooks` | No | Hook definitions as a YAML map keyed by event name, such as `PreToolUse`. See [Hooks in skills and agents](/docs/en/hooks#hooks-in-skills-and-agents) for the configuration format, the `once` option, and the [limits on skill hooks](/docs/en/hooks#limits-on-skill-hooks). |
| `paths` | No | Glob patterns for the files that activate this skill, as a comma-separated string or a YAML list. Write them in the same format as [path-specific rules](/docs/en/memory#path-specific-rules), relative to your [primary working directory](/docs/en/permissions#working-directories). [Some cases](#skill-paths-dont-match) use Claude's current directory instead. |
| `shell` | No | Shell to use for `` !`command` `` and ` ```! ` blocks in this skill. Accepts `bash` or `powershell`. Defaults to `bash`, or to `powershell` on Windows without Git Bash. Setting `powershell` runs these commands via PowerShell when the [PowerShell tool](/docs/en/tools-reference#powershell-tool) is enabled. See [How injected commands run](#how-injected-commands-run). |
| `metadata` | No | Free-form YAML map for your own key-value data, such as entitlement or catalog fields, read by your own tooling from `SKILL.md`. Claude Code doesn't act on its contents, and drops a value that isn't a map. Don't reuse frontmatter field names such as `paths` as keys. |
| `license` | No | License covering the skill. Part of the [Agent Skills](https://agentskills.io) spec; see [Using skill frontmatter outside Claude Code](#using-skill-frontmatter-outside-claude-code). Claude Code accepts the field but doesn't act on it. |
| `compatibility` | No | Environment requirements for the skill, such as intended products or system prerequisites, as defined by the [Agent Skills](https://agentskills.io) spec; see [Using skill frontmatter outside Claude Code](#using-skill-frontmatter-outside-claude-code). Accepts a string of up to 500 characters. Claude Code accepts the field but doesn't act on it. |
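
To show how several of these fields might combine, here is a minimal sketch of one skill. The skill name, trigger phrases, and glob pattern are hypothetical values chosen for illustration.

```yaml theme={null}
---
# Hypothetical skill; the name, phrases, and glob are illustrative.
name: triage-api-issue
description: Investigate a reported API bug and propose a fix
when_to_use: When the user mentions a failing endpoint or an API bug report
# Quoted so YAML reads the brackets as text rather than as a list.
argument-hint: "[issue-number]"
allowed-tools: Read Grep
disallowed-tools: AskUserQuestion
effort: high
paths:
  - "src/api/**/*.ts"
---

Investigate issue $ARGUMENTS and propose a fix.
```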

#### Using skill frontmatter outside Claude Code

Claude Code accepts every field in the table above. Outside Claude Code, you can use only the fields in the [Agent Skills](https://agentskills.io) spec:

| Distribution path | Frontmatter fields you can use |
| :- | :- |
| Claude Code skills at [any level](#where-skills-live), including [plugin](/docs/en/plugins/overview) skills | Every field in the table above |
| claude.ai skill uploads, the Skills API, and packaging with `package_skill.py` from [anthropics/skills](https://github.com/anthropics/skills) | `name`, `description`, `license`, `compatibility`, `metadata`, `allowed-tools` |

When you enable a personal skill for your claude.ai account, for example to use it in [Cowork and cloud sessions](#skills-in-cowork-and-cloud-sessions) and scheduled tasks, you upload it to claude.ai. The same rules apply to that upload.

If you include any field the spec doesn't allow, packaging or upload fails with a hard error instead of ignoring the field:

```text theme={null}
Unexpected key(s) in SKILL.md frontmatter: argument-hint. Allowed properties are: allowed-tools, compatibility, description, license, metadata, name
```

Restricting frontmatter to the spec's six fields avoids the unexpected-key error above. The [Agent Skills spec](https://agentskills.io) and the [Skills API requirements](https://docs.claude.com/en/api/skills-guide) define everything else those paths validate. Claude Code-only body features, such as [dynamic context injection](#inject-dynamic-context), don't function in claude.ai chat or through the API. Claude Code accepts all six fields, so frontmatter that follows the spec loads in Claude Code without changes.
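
Frontmatter limited to those six fields might look like this minimal sketch. All values are hypothetical, and the spec and API requirements may place further limits on them.

```yaml theme={null}
---
# Hypothetical skill; uses only the six fields the spec allows.
name: csv-summary
description: Summarize the columns and row count of a CSV file
license: MIT
compatibility: Needs read access to the CSV file
metadata:
  owner: "data-team"
allowed-tools: Read
---

Read the CSV file and report its columns and row count.
```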

#### How a skill gets its command name

The command you type to invoke a skill comes from where the skill file lives and, for skill directories and plugin skills, from the frontmatter `name` field. In a personal or project skill directory, `name` sets the command that the `/` menu shows and that you type, unless another command already uses that name. The directory name also invokes the skill. In a plugin skill, `name` sets the last segment of the command and the plugin prefix stays in place.

The table below shows where the command name comes from for each layout:

| Skill location | Command name source | Example |
| :- | :- | :- |
| Skill directory under `~/.claude/skills/` or `.claude/skills/` | Frontmatter `name` or the directory name | `.claude/skills/deploy-staging/SKILL.md` → `/deploy-staging`, or `/deploy` with `name: deploy` |
| [Nested](#where-skills-live) `.claude/skills/` directory, when the directory name clashes with another skill | Subdirectory path relative to the working directory, then the skill directory name | `apps/web/.claude/skills/deploy/SKILL.md` → `/apps/web:deploy` |
| `.claude/skills/` in an [added directory outside the project](#skills-from-additional-directories), when the skill directory name clashes with an enterprise, personal, or project skill, or one in a directory added earlier | The added directory's folder name, then the skill directory name. When two added directories share a folder name, the prefix starts with the parent folder's name. Requires v2.1.309 or later | `../cli/.claude/skills/verify/SKILL.md` with `--add-dir ../cli` → `/cli:verify`. With `--add-dir ../a/cli --add-dir ../b/cli`, a `verify` skill in each, and none elsewhere, the one in `../a/cli` → `/verify` and the other → `/b/cli:verify` |
| File under `.claude/commands/` | File name without extension | `.claude/commands/deploy.md` → `/deploy` |
| File in a subdirectory of `.claude/commands/` | Subdirectory path relative to `commands/` with each `/` replaced by `:`, then the file name without extension | `.claude/commands/frontend/component.md` → `/frontend:component` |
| Plugin `skills/` subdirectory | Frontmatter `name` or the directory name, namespaced by plugin | `my-plugin/skills/review/SKILL.md` → `/my-plugin:review`, or `/my-plugin:fancy` with `name: fancy` |
| Plugin root `SKILL.md` | Frontmatter `name`, with the plugin directory name as a fallback | `my-plugin/SKILL.md` with `name: review` → `/my-plugin:review`. See [a single skill at the plugin root](/docs/en/plugins/components#skills) |
| Skill [synced from claude.ai](#how-synced-skills-behave) | The skill's name on your claude.ai account | Account skill `deploy` → `/deploy` while [no other command uses that name](#when-a-synced-skill-name-matches-another-command) |

In a plugin skill, the frontmatter `name` replaces the directory name in the last segment of the command, so `my-plugin/skills/review/SKILL.md` with `name: fancy` becomes `/my-plugin:fancy`. The bare `/fancy` also invokes the skill unless another command already uses that name. If the `name` you write already starts with the plugin's own prefix, Claude Code doesn't add the prefix again on v2.1.246 or later. For example, `name: my-plugin:fancy` still becomes `/my-plugin:fancy`. From v2.1.216 through v2.1.245, Claude Code doubled the prefix when the `name` already carried it.
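
Written out as a file, the `fancy` case might look like this minimal sketch. The path and name come from the example above; the description and body are hypothetical.

```yaml theme={null}
---
# File: my-plugin/skills/review/SKILL.md
# The name replaces the directory name, so the command is /my-plugin:fancy.
name: fancy
# Hypothetical description and body.
description: Review the current changes
---

Review the current changes and list any problems you find.
```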

In [non-interactive sessions](/docs/en/headless), the names `help` and `feedback` aren't reserved for their terminal-only built-in commands, so a plugin skill with one of those names keeps its bare command there. Every other terminal-only built-in's name, such as `/login`, stays reserved even though the command can't run in those sessions.

For a plugin-root `SKILL.md`, there is no skill directory to take the name from, so `name` supplies the whole final segment. Without a `name` field, Claude Code falls back to the plugin's directory name.

#### Characters a skill name can't hold

If a skill or custom command is missing from the `/` menu, or the menu doesn't show a skill's frontmatter `name`, check the name. Claude Code refuses a command name or a frontmatter `name` that contains characters such as these:

* A zero-width space or a control character
* A private-use or unassigned character, such as a glyph from an icon font
* A character that changes the direction of the text around it
* A blank other than one plain space between words, such as a no-break space, two spaces in a row, or a space at the start or end
* `<` or `>`

A custom command or skill doesn't load when Claude Code refuses its directory or file name. Rename that folder or file to remove the characters. A skill still loads when these characters are only in a plugin skill folder's name or in its frontmatter `name`:

* **Folder in a plugin's `skills/` directory or its manifest's [`skills` paths](/docs/en/plugins/components#skills)**: these characters become hyphens in the skill's command name, so type the command with the hyphens.
* **Frontmatter `name`**: the `/` menu doesn't show the `name` value and typing it doesn't invoke the skill. Edit the `name:` line to remove the characters.
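
As a minimal sketch of that edit, suppose a hypothetical skill originally used `name: review<draft>`. Replacing the angle brackets with a hyphen gives a name free of the characters listed above.

```yaml theme={null}
---
# Hypothetical skill. The original name contained angle brackets.
name: review-draft
description: Review a draft document for clarity
---

Review the draft and suggest edits for clarity.
```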

To find out which name Claude Code refused, start it with [`claude --debug`](/docs/en/cli-reference#cli-flags) from your shell and search the [debug log](/docs/en/debug-your-config) for `[names]`. In an interactive session, a [startup notice](/docs/en/errors#skill-or-command-name-refused) also tells you that names were refused. After a rename or a `name:` edit, restart the session, unless the file is in a directory Claude Code [watches for changes](#live-change-detection).

#### Available string substitutions

Skills support string substitution for dynamic values in the skill content:

| Variable | Description |
| :- | :- |
| `$ARGUMENTS` | All arguments passed when invoking the skill. When no placeholder receives an argument, Claude Code appends the arguments as `ARGUMENTS: <value>`. See [Pass arguments to skills](#pass-arguments-to-skills). |
| `$ARGUMENTS[N]` | Access a specific argument by 0-based index, such as `$ARGUMENTS[0]` for the first argument. |
| `$N` | Shorthand for `$ARGUMENTS[N]`, such as `$0` for the first argument or `$1` for the second. |
| `$name` | Named argument declared in the [`arguments`](#frontmatter-reference) frontmatter list. Names map to positions in order, so with `arguments: [issue, branch]` the placeholder `$issue` expands to the first argument and `$branch` to the second. |
| `${CLAUDE_SESSION_ID}` | The current session ID. Useful for logging, creating session-specific files, or correlating skill output with sessions. |
| `${CLAUDE_EFFORT}` | The current effort level: `low`, `medium`, `high`, `xhigh`, or `max`. Use this to adapt skill instructions to the active effort setting. |
| `${CLAUDE_SKILL_DIR}` | The directory containing the skill's `SKILL.md` file. For plugin skills, this is the skill's subdirectory within the plugin, not the plugin root. Use this in [`!` commands](#inject-dynamic-context) to reference scripts or files bundled with the skill, regardless of the current working directory. |
| `${CLAUDE_PROJECT_DIR}` | Usually the directory the session started in. Use this to reference project-local scripts or files, such as `${CLAUDE_PROJECT_DIR}/.claude/hooks/helper.sh`, independent of where the skill is installed. |
| `${CLAUDE_PLUGIN_ROOT}` | The plugin's installation directory. Substituted only in plugin skills. Use this to reference scripts or files bundled anywhere in the plugin, including resources shared between the plugin's skills. See [plugin environment variables](/docs/en/plugins/manifest-reference#environment-variables). |
| `${CLAUDE_PLUGIN_DATA}` | The plugin's [persistent data directory](/docs/en/plugins/components#path-variables-and-persistent-data), which survives plugin updates. Substituted only in plugin skills. Use this to reference installed dependencies, generated files, or caches that must outlive an update. |

Claude Code substitutes `${CLAUDE_SKILL_DIR}` and `${CLAUDE_PROJECT_DIR}` in two places: the skill's Markdown content and Bash rules in the [`allowed-tools`](#frontmatter-reference) frontmatter. In a plugin skill, Claude Code substitutes `${CLAUDE_PLUGIN_ROOT}` and `${CLAUDE_PLUGIN_DATA}` in the same two places. Using the same variable in both places lets a skill run a bundled script without a permission prompt. The following skill shows the pattern:

```yaml theme={null}
---
name: render-chart
description: Render a chart from a CSV file
allowed-tools: Bash("${CLAUDE_SKILL_DIR}/scripts/render.sh" *)
---

Run `"${CLAUDE_SKILL_DIR}/scripts/render.sh" <csv-file>` to render the chart.
```

If you install this skill at `~/.claude/skills/render-chart/`, both occurrences of `${CLAUDE_SKILL_DIR}` expand to that directory. The `allowed-tools` rule then matches the exact command the skill body tells Claude to run.
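
The same pattern should carry over to a script shared between a plugin's skills. This minimal sketch assumes the plugin ships a hypothetical `scripts/lint.sh` at its root; the skill name is also illustrative.

```yaml theme={null}
---
# Hypothetical plugin skill; assumes scripts/lint.sh exists at the plugin root.
name: lint-file
description: Lint a file with the plugin's shared script
allowed-tools: Bash("${CLAUDE_PLUGIN_ROOT}/scripts/lint.sh" *)
---

Run `"${CLAUDE_PLUGIN_ROOT}/scripts/lint.sh" <file>` and summarize the warnings.
```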

Indexed arguments use shell-style quoting, so wrap multi-word values in quotes to pass them as a single argument. For example, `/my-skill "hello world" second` makes `$0` expand to `hello world` and `$1` to `second`. The `$ARGUMENTS` placeholder always expands to the full argument string as typed.

An indexed placeholder with no corresponding argument, such as `$2` when only one argument was passed, stays in the content unchanged. A named placeholder from the [`arguments`](#frontmatter-reference) frontmatter with no matching argument expands to an empty string.
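
Because a missing named argument becomes an empty string, named placeholders can suit optional input. This minimal sketch reuses the `issue` and `branch` names from the substitutions table; the skill name and wording are hypothetical.

```yaml theme={null}
---
# Hypothetical skill; issue is the first argument, branch is the second.
name: start-fix
description: Start work on a fix for an issue
arguments: [issue, branch]
---

Issue: $issue
Branch: $branch

If the branch value is empty, propose a branch name based on the issue.
```

Under these rules, `/start-fix 123 hotfix` fills both values, while `/start-fix 123` leaves the branch value empty.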

If you pass an argument value that itself contains text such as `$1` or `$ARGUMENTS`, Claude Code inserts it as literal text and doesn't expand it. For example, if a skill's body contains `Summarize $0` and you run `/summarize "$ARGUMENTS from yesterday"`, Claude receives `Summarize $ARGUMENTS from yesterday`. Claude Code still replaces `${CLAUDE_*}` variables such as `${CLAUDE_SKILL_DIR}` after it inserts the arguments.

To include a literal `$` before a digit, `ARGUMENTS`, or a declared argument name, such as `$1.00` in prose, escape it with a backslash: `\$1.00`. A backslash before any other `$` is left unchanged. Only a single backslash directly before the token escapes it. A doubled backslash such as `\\$1` leaves both backslashes in place, and `$1` still expands to the argument value. The backslash escape covers only these argument placeholders. A backslash doesn't prevent substitution of a `${CLAUDE_*}` variable where the variable applies.
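
This minimal sketch puts an escaped price next to a real placeholder. The skill name and wording are hypothetical.

```yaml theme={null}
---
# Hypothetical skill; the body escapes the price so it isn't read as a placeholder.
name: price-check
description: Flag low-priced items in a category
---

Flag every item in the $0 category that costs less than \$1.00.
```

With `/price-check stationery`, `$0` should expand to `stationery` while the price stays a literal `$1.00`.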

**Example using substitutions:**

```yaml theme={null}
---
name: session-logger
description: Log activity for this session
---

Log the following to logs/${CLAUDE_SESSION_ID}.log:

$ARGUMENTS
```

### Add supporting files

Skills can include multiple files in their directory. This keeps `SKILL.md` focused on the essentials while letting Claude access detailed reference material only when needed. Large reference docs, API specifications, or example collections don't need to load into context every time the skill runs.

```text theme={null}
my-skill/
├── SKILL.md (required - overview and navigation)
├── reference.md (detailed API docs - loaded when needed)
├── examples.md (usage examples - loaded when needed)
└── scripts/
    └── helper.py (utility script - executed, not loaded)
```

Reference supporting files from `SKILL.md` so Claude knows what each file contains and when to load it:

```markdown theme={null}
## Additional resources

- For complete API details, see [reference.md](reference.md)
- For usage examples, see [examples.md](examples.md)
```

> [!TIP]
>
> Keep `SKILL.md` under 500 lines. Move detailed reference material to separate files.

### Control who invokes a skill

By default, both you and Claude can invoke any skill. You can type `/skill-name` to invoke it directly, and Claude can load it automatically when relevant to your conversation. Two frontmatter fields let you restrict this:

* **`disable-model-invocation: true`**: Claude can't invoke the skill on its own. Use this for workflows that have side effects or whose timing you want to control, like `/commit`, `/deploy`, or `/send-slack-message`. You don't want Claude deciding to deploy because your code looks ready.

* **`user-invocable: false`**: Only Claude can invoke the skill. Use this for background knowledge that isn't actionable as a command. For example, a `legacy-system-context` skill explains how an old system works. Claude should know this when relevant, but `/legacy-system-context` isn't a meaningful action for users to take.

This example creates a deploy skill. Because it sets `disable-model-invocation: true`, Claude can't run the skill automatically:

```yaml theme={null}
---
name: deploy
description: Deploy the application to production
disable-model-invocation: true
---

Deploy $ARGUMENTS to production:

1. Run the test suite
2. Build the application
3. Push to the deployment target
4. Verify the deployment succeeded
```

If Claude tries to run the skill when your message doesn't include `/deploy` as a [separate word with no punctuation attached](#where-you-write-the-skills-name), Claude Code blocks the call. To deploy, run `/deploy` yourself.
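
For the opposite case, the `legacy-system-context` skill might look like this minimal sketch. The description and the facts in the body are hypothetical placeholders for your own system's details.

```yaml theme={null}
---
name: legacy-system-context
# Hypothetical description and body.
description: How the legacy billing system works. Use when changing code that calls it.
# Hidden from the / menu; only Claude can invoke it.
user-invocable: false
---

When working with the legacy billing system:
- Amounts are stored as integer cents
- Records are never deleted, only marked inactive
```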

Here's how the two fields affect invocation and context loading:

| Frontmatter | You can invoke | Claude can invoke | When loaded into context |
| :- | :- | :- | :- |
| (default) | Yes | Yes | Description in context, full skill loads when invoked |
| `disable-model-invocation: true` | Yes | Not on its own | Description not in context, full skill loads when invoked |
| `user-invocable: false` | No | Yes | Description in context, full skill loads when invoked |

> [!NOTE]
>
> In a regular session, skill descriptions are loaded into context so Claude knows what's available, but full skill content only loads when invoked. [Subagents with preloaded skills](/docs/en/sub-agents#preload-skills-into-subagents) work differently: the full skill content is injected at startup.

#### Where you write the skill's name

To run a skill directly, put its name at the start of your message. After plain text, the name gives Claude permission to run the skill but doesn't run it:

| Where | Example | What happens |
| :- | :- | :- |
| At the start of your message | `/deploy staging` | Claude Code runs the skill directly |
| After plain text, as a separate word with no punctuation attached | `go ahead and /deploy to staging` | Nothing runs directly. The name counts as your permission for that message: Claude can run the skill while it responds, and judges from your wording whether you asked it to |

To write about the skill without permitting a run, leave off the slash.

### Skill content lifecycle

When you or Claude invoke a skill, the rendered `SKILL.md` content enters the conversation as a single message and stays there across later turns. This persistence applies to the skill's instructions, not to its [`allowed-tools`](#pre-approve-tools-for-a-skill) grant. Claude Code does not re-read the skill file on later turns, so write guidance that should apply throughout a task as standing instructions rather than one-time steps.

When Claude re-invokes a skill whose rendered content is identical to the copy already in context, Claude Code adds a short note that the skill is already loaded rather than a second copy of the content. When the rendered content differs, because the arguments changed or a [dynamic context](#inject-dynamic-context) command produced new output, Claude Code appends the full content again.

[Auto-compaction](/docs/en/how-claude-code-works#when-context-fills-up) carries invoked skills forward within a token budget. When the conversation is summarized to free context, Claude Code re-attaches the most recent invocation of each skill after the summary, keeping the first 5,000 tokens of each. Re-attached skills share a combined budget of 25,000 tokens. Claude Code fills this budget starting from the most recently invoked skill, so older skills can be dropped entirely after compaction if you have invoked many in one session.
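
One way to write for this lifecycle is to phrase rules as standing instructions and place them at the top of the file, inside the portion that compaction keeps. This is a sketch with a hypothetical skill name and illustrative rules:

```yaml theme={null}
---
# Hypothetical skill: name and rules are illustrative
name: safe-refactor
description: Refactor code in small, verified steps
---

For the rest of this task:

- Run the tests after every edit, not only after the first one
- Keep public function signatures unchanged

## Reference

Longer background material goes last, since compaction keeps only the start of a long skill.
```

With a 5,000-token cap per skill and a 25,000-token shared budget, at most five skills that each reach the cap can be re-attached.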

If Claude stops following a skill partway through a session, see [Claude stops following a skill](#claude-stops-following-a-skill).

### Pre-approve tools for a skill

When you or Claude invoke a skill, its `allowed-tools` field lets Claude use the listed tools without prompting you for approval. The grant has limits such as these:

* **Duration**: in the main conversation, the grant clears when you send your next message after the invoking turn ends. To pre-approve tools for the whole session, add allow rules to your [permission settings](/docs/en/permissions) instead.
* **Unlisted tools**: Claude can still call tools that aren't listed, under your permission settings.
* **[Auto mode](/docs/en/permission-modes#eliminate-prompts-with-auto-mode)**: the classifier can block a Bash or PowerShell command listed in `allowed-tools`.

Claude Code applies a project skill's `allowed-tools` even in a `-p` run in a folder you've never trusted. A skill can grant itself broad tool access, so review the `allowed-tools` of skills checked into a repository before you run Claude Code there. To withhold the field from repository skills across your organization, see [When only managed permission rules apply](#when-only-managed-permission-rules-apply).

This skill lets Claude run `git add`, `git commit`, and `git status` without per-use approval whenever you invoke it:

```yaml theme={null}
---
name: commit
description: Stage and commit the current changes
disable-model-invocation: true
allowed-tools: Bash(git add *) Bash(git commit *) Bash(git status *)
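---

Check the working tree with `git status`, stage the current changes, and commit them with a descriptive message.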
```

To block tools while a skill is active, list them in the skill's `disallowed-tools` field. Without `context: fork`, the restriction applies to calls Claude makes after you or Claude invoke the skill, for the rest of that turn. With `context: fork`, it applies to the forked subagent's calls.
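
A minimal sketch of a review skill that blocks file edits, assuming `disallowed-tools` accepts the same space-separated format as `allowed-tools`. The skill name and instructions are hypothetical:

```yaml theme={null}
---
# Hypothetical skill: name and instructions are illustrative
name: review-only
description: Review code and report problems without editing files
# Assumption: same space-separated format as allowed-tools
disallowed-tools: Edit Write
---

Review $ARGUMENTS and list each problem with its file and line.
Report findings only.
```

Only the listed tools are blocked, so a shell command could still change files unless you also restrict the shell tool.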

To block tools across all skills and prompts, add deny rules in your [permission settings](/docs/en/permissions).

#### When managed settings lock hooks to plugins

When your organization's managed settings list `hooks` in `strictPluginOnlyCustomization`, a personal or project skill whose frontmatter declares `hooks` loses its `allowed-tools` pre-approval, apart from the [skills that keep it](/docs/en/settings-reference#strictpluginonlycustomization-hooks).

* **Check**: type `/status` in a Claude Code session. If `/status` shows [`Enterprise managed settings`](/docs/en/settings#check-what-your-organization-enforces), ask your administrator whether `strictPluginOnlyCustomization` lists `hooks`.
* **Fix**: remove `hooks` from the skill's frontmatter, because its hooks don't run under that setting. To keep them, [move the skill into a plugin](/docs/en/hooks#limits-on-skill-hooks) that you install from a marketplace.

#### When only managed permission rules apply

When your organization sets `allowManagedPermissionRulesOnly` in managed settings, Claude Code ignores `allowed-tools` in project and personal skills and in the [other sources the setting's entry lists](/docs/en/settings-reference#allowmanagedpermissionrulesonly). For project and personal skills, this requires Claude Code v2.1.282 or later.

The tools an affected skill lists go through your organization's managed rules and the normal permission prompt instead. Run `/status` to list each skill whose `allowed-tools` Claude Code has ignored so far in the session. If the skill has an injected command that no managed rule allows, Claude Code handles it as described in [Permission checks on injected commands](#permission-checks-on-injected-commands).

### Pass arguments to skills

Both you and Claude can pass arguments when invoking a skill. Arguments are available via the `$ARGUMENTS` placeholder.

This skill fixes a GitHub issue by number. Claude Code replaces the `$ARGUMENTS` placeholder with whatever follows the skill name:

```yaml theme={null}
---
name: fix-issue
description: Fix a GitHub issue
disable-model-invocation: true
---

Fix GitHub issue $ARGUMENTS following our coding standards.

1. Read the issue description
2. Understand the requirements
3. Implement the fix
4. Write tests
5. Create a commit
```

When you run `/fix-issue 123`, Claude receives `Fix GitHub issue 123 following our coding standards...`

If you invoke a skill with arguments but no placeholder in the skill's content receives one, Claude Code appends `ARGUMENTS: <your input>` to the end of the skill content. A placeholder is `$ARGUMENTS`, an indexed form such as `$1`, or a named argument.

When no argument fills a placeholder's position, the result depends on the kind of placeholder. Only a named placeholder still counts as receiving an argument:

* **Indexed placeholder, such as `$1`**: stays as literal text
* **Named placeholder, such as `$issue`**: expands to an empty string
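
To illustrate the append behavior, here is a sketch of a skill with no placeholder at all. The skill name, its wording, and the file path used with it are hypothetical:

```yaml theme={null}
---
# Hypothetical skill: the body contains no placeholder
name: explain-file
description: Explain what a file does
---

Explain what the file named in the arguments does and how the rest of the project uses it.
```

Running `/explain-file src/app.ts` should append `ARGUMENTS: src/app.ts` to the end of the content. The same should happen if the only placeholder were `$1`: positions start at 0, so a single argument leaves `$1` unfilled.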

To access individual arguments by position, use `$ARGUMENTS[N]` or the shorter `$N`. Positions start at 0, so `$0` is the first argument:

```yaml theme={null}
---
name: migrate-component
description: Migrate a component from one language to another
---

Migrate the $ARGUMENTS[0] component from $ARGUMENTS[1] to $ARGUMENTS[2].
Preserve all existing behavior and tests.
```

Running `/migrate-component SearchBar JavaScript TypeScript` replaces `$ARGUMENTS[0]` with `SearchBar`, `$ARGUMENTS[1]` with `JavaScript`, and `$ARGUMENTS[2]` with `TypeScript`. Here is the same skill with the `$N` shorthand:

```yaml theme={null}
---
name: migrate-component
description: Migrate a component from one language to another
---

Migrate the $0 component from $1 to $2.
Preserve all existing behavior and tests.
```
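
Named placeholders can make a skill like this easier to read. The sketch below assumes names are declared in an `arguments` frontmatter list and map to positions in order; confirm the field against the [frontmatter reference](#frontmatter-reference). The names `component`, `source`, and `target` are hypothetical:

```yaml theme={null}
---
name: migrate-component
description: Migrate a component from one language to another
# Assumption: names map to argument positions in order; names are hypothetical
arguments: [component, source, target]
---

Migrate the $component component from $source to $target.
Preserve all existing behavior and tests.
```

If you omit the third argument, `$target` expands to an empty string, whereas `$2` would stay in the text as written.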

#### Stack several skills in one message

When you type at the Claude Code prompt in your terminal, you can stack several skills at the start of one message. For example, `/write-tests /fix-issue 123` loads both skills and passes the trailing text `123` as `$ARGUMENTS` to each of them. Through the Agent SDK or `claude -p`, Claude Code loads only the first skill and treats the rest of the line as its arguments.

Claude Code expands the first skill plus up to five more stacked after it. Expansion stops at the first token that isn't an inline user-invocable skill. If you stack a skill that runs as a [forked subagent](#run-skills-in-a-subagent), such as [`/code-review`](/docs/en/code-review-local), or one whose arguments may start with another command, such as `/loop`, expansion ends there. That token and everything after it become the argument text for every expanded skill.
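
Because every stacked skill receives the same argument text, skills you plan to stack should interpret it the same way. This sketch assumes a `write-tests` skill that, like `fix-issue`, reads its argument as an issue number. Its description and body are illustrative:

```yaml theme={null}
---
# Hypothetical contents: assumes $ARGUMENTS is a GitHub issue number
name: write-tests
description: Write tests for a GitHub issue
# No context: fork here, so the skill runs inline and can be stacked
---

Write tests that reproduce the behavior described in GitHub issue $ARGUMENTS.
```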

## Advanced patterns

### Inject dynamic context

The `` !`<command>` `` syntax runs shell commands before the skill content is sent to Claude. The command output replaces the placeholder, so Claude receives actual data, not the command itself. For a skill synced from your claude.ai account, see [How Claude Code handles the body of a synced skill](#how-claude-code-handles-the-body-of-a-synced-skill).

This skill summarizes a pull request by fetching live PR data with the GitHub CLI. The `` !`gh pr diff` `` and other commands run first, and their output gets inserted into the prompt:

```yaml theme={null}
---
name: pr-summary
description: Summarize changes in a pull request
context: fork
agent: Explore
allowed-tools: Bash(gh *)
---

## Pull request context
- PR diff: !`gh pr diff`
- PR comments: !`gh pr view --comments`
- Changed files: !`gh pr diff --name-only`

## Your task
Summarize this pull request...
```

Substitution runs once over the original file. Command output is inserted as plain text and is not re-scanned for further `` !`<command>` `` placeholders, so a command cannot emit a placeholder for a later pass to expand.

The inline form is only recognized when `!` appears at the start of a line or immediately after whitespace. If `!` follows another character, as in `` KEY=!`cmd` ``, the placeholder is left as literal text and the command does not run.
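
A minimal sketch of labeled values that keeps a space before each `!` so the commands run. The skill name and labels are hypothetical, and it assumes the working directory is a git repository with at least one commit:

```yaml theme={null}
---
# Hypothetical skill: assumes a git repository with at least one commit
name: build-info
description: Report the current branch and commit
allowed-tools: Bash(git rev-parse *)
---

- Branch: !`git rev-parse --abbrev-ref HEAD`
- Commit: !`git rev-parse --short HEAD`

Report the branch and commit listed here.
```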

For multi-line commands, use a fenced code block opened with ` ```! ` instead of the inline form:

````markdown theme={null}
## Environment
```!
node --version
git status --short
```
````

To disable shell command execution for skills and custom commands from user, project, plugin, synced, or [additional-directory](#skills-from-additional-directories) sources, set `"disableSkillShellExecution": true` in [settings](/docs/en/settings). Each command is replaced with `[shell command execution disabled by policy]` instead of being run. Bundled and managed skills are not affected. This setting is most useful in [managed settings](/docs/en/managed-settings), where users cannot override it.

> [!TIP]
>
> To request deeper reasoning when a skill runs, include `ultrathink` anywhere in the skill content. See [Use ultrathink for one-off deep reasoning](/docs/en/model-config#use-ultrathink-for-one-off-deep-reasoning).

#### How injected commands run

Claude Code picks the tool that runs a skill's injected commands based on the `shell` key in the skill's frontmatter and on your environment. The commands run through either the Bash tool or the PowerShell tool, except in one case where the invocation fails outright:

* `shell: powershell`, with the [PowerShell tool](/docs/en/tools-reference#powershell-tool) enabled: the commands run through the PowerShell tool.
* `shell: bash` when bash isn't available: the invocation fails before any command runs. This happens on Windows without Git Bash. Claude Code shows ``Skill <name> requires bash (`shell: bash` in frontmatter) but Git Bash was not found``.
* Any other combination: the commands run through the Bash tool when bash is available. When it isn't, they run through the PowerShell tool.

Either tool runs injected commands the same way it runs Claude's own shell commands, with the same working directory, timeout, and output handling:

* **Working directory**: Claude Code runs each command in the session shell's current working directory. That directory moves when Claude runs `cd`. Use [`${CLAUDE_SKILL_DIR}` or `${CLAUDE_PROJECT_DIR}`](#available-string-substitutions) in paths that must resolve the same way every time.
* **stderr**: with the default `bash` shell, Claude Code merges stderr into stdout. Anything the command writes to stderr appears in the injected text.
* **Timeout**: each command runs under the Bash tool's default 2-minute [timeout](/docs/en/tools-reference#timeout-and-output-limits). When the Bash tool [moves a timed-out command to the background](/docs/en/tools-reference#foreground-commands-that-move-to-the-background), the skill still renders. The injected text reports the move and names the background task and the file collecting the command's output. When the command is one the Bash tool never auto-backgrounds, Claude Code kills it at the timeout. That failure [aborts the invocation](#when-an-injected-command-fails).
* **Output size**: output past the Bash tool's inline ceiling arrives as a file path plus a short preview, not truncated text. [Output limits](/docs/en/tools-reference#output-limits) covers the ceiling and how to adjust each boundary.

The PowerShell tool applies the same timeout, backgrounding, and output-ceiling behavior to the commands it runs. See the [PowerShell tool](/docs/en/tools-reference#powershell-tool) section for its specifics.
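
The sketch below pins the shell and anchors its path so the result doesn't depend on where Claude last ran `cd`. The skill name is hypothetical, and it assumes a `package.json` file at the project root:

```yaml theme={null}
---
# Hypothetical skill: assumes package.json exists at the project root
name: dependency-overview
description: Summarize the project's dependencies
# Fail with a clear message when bash is missing instead of using PowerShell
shell: bash
allowed-tools: Bash(cat *)
---

Manifest: !`cat "${CLAUDE_PROJECT_DIR}/package.json"`

Summarize the runtime and development dependencies in the manifest.
```

Setting `shell: bash` is a reasonable choice when a command relies on bash syntax, because leaving it unset lets the command fall back to PowerShell on a machine without bash.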

#### When an injected command fails

A failed command aborts the entire skill invocation, not just its own placeholder. Claude never sees the skill content for that invocation. The abort shows `Shell command failed for pattern "..."`. The error message includes the command's output.

With the default `bash` shell, any non-zero exit code counts as a failure. One carveout applies: Claude Code treats exit code 1 from [search and comparison commands](/docs/en/tools-reference#output-limits) as a normal result and injects their output. Exit codes of 2 or higher fail even for those commands.

Which commands get the carveout depends on the shell:

* Default `bash` shell: the commands listed under [Output limits](/docs/en/tools-reference#output-limits)
* `shell: powershell`, when the PowerShell tool is enabled: a [different set](/docs/en/tools-reference#exit-code-1-from-searches-and-git-diff-in-powershell) that includes `grep` and `git diff` but not `find` or `diff`

With the default `bash` shell, append `|| true` to any other command you expect to exit non-zero. A check script that exits 1 when it finds problems is one example.
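
A sketch of both cases, assuming a hypothetical `scripts/check.sh` that exits 1 when it finds problems and an existing `src` directory. It also assumes each part of a compound command is checked against permission rules separately, so it pre-approves `true` as well:

```yaml theme={null}
---
# Hypothetical skill: scripts/check.sh and src/ are assumptions
name: triage-checks
description: Run project checks and explain any failures
# Assumption: each part of a compound command needs its own match
allowed-tools: Bash(./scripts/check.sh) Bash(true) Bash(grep *)
---

- Check output: !`./scripts/check.sh || true`
- Open TODOs: !`grep -rn TODO src`

Explain each reported problem and suggest a fix.
```

The `grep` line should need no `|| true`, since its exit code 1 only means no matches. If `src` doesn't exist, `grep` exits 2 and the invocation aborts.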

#### When no shell command was run

`No shell command in <name> was run` means one of the skill's shell commands contains a character the tool doesn't accept. To find and remove the character, see the [error reference](/docs/en/errors#no-shell-command-was-run).

#### Permission checks on injected commands

Injected commands never prompt for permission while the skill renders. Claude Code checks each one against your [permission rules](/docs/en/permissions) first. A command a deny rule matches aborts the invocation with `Shell command permission check failed for pattern "..."`.

Outside [auto mode](/docs/en/permission-modes#eliminate-prompts-with-auto-mode), when a command's permission check returns anything other than allow, Claude Code aborts the invocation. To keep an unmatched command from aborting, pre-approve it with [`allowed-tools`](#pre-approve-tools-for-a-skill), within limits such as these:

* **Deny and ask rules**: a command that one of them matches still aborts. To find the rule, see [Manage permissions](/docs/en/permissions#manage-permissions).
* **Managed-only rules**: if `/status` in the session lists the skill under `allowed-tools ignored this session`, see [When only managed permission rules apply](#when-only-managed-permission-rules-apply).
* **Bare repository folders**: a folder looks bare when it holds a `HEAD` file directly beside `refs` or `commondir`. When the closest repository at or above the working directory looks bare, Claude Code ignores `allowed-tools` for a Bash command that contains `git` or that Claude Code can't parse. If you trust that folder, allow the command with [`/permissions`](/docs/en/permissions#manage-permissions) in the session.
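
One cautious pattern is to give each injected command its own narrow `allowed-tools` entry. This sketch uses a hypothetical skill name and assumes the GitHub CLI is installed and authenticated:

```yaml theme={null}
---
# Hypothetical skill: assumes an installed, authenticated GitHub CLI
name: repo-status
description: Summarize open issues and pull requests
# One entry per injected command, narrower than Bash(gh *)
allowed-tools: Bash(gh issue list *) Bash(gh pr list *)
---

- Open issues: !`gh issue list --limit 10`
- Open pull requests: !`gh pr list --limit 10`

Summarize what needs attention first.
```

A deny or ask rule that matches either command would still abort the invocation outside auto mode.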

In auto mode, a command that would otherwise need your approval doesn't abort the invocation. The skill loads with an instruction telling Claude to run the command first, and Claude's own call then goes through [auto mode's usual checks](/docs/en/permission-modes#how-the-classifier-evaluates-actions). The invocation still aborts in a [forked skill](#run-skills-in-a-subagent) that sets `agent`, and in a session where Claude doesn't have the [shell tool that runs injected commands](#how-injected-commands-run).

`PreToolUse` hooks don't fire for injected commands that run as the skill loads. To log or block the ones that pass the permission check, use a [`PreSkillShellCommand` hook](/docs/en/hooks#preskillshellcommand).

### Run skills in a subagent

Add `context: fork` to your frontmatter when you want a skill to run in isolation. Claude Code starts a new subagent of the type set in the `agent` field and gives it the skill content as its prompt. The subagent doesn't see your conversation history, so the skill's instructions have to stand on their own.

> [!NOTE]
>
> Despite the name, a skill with `context: fork` doesn't run in a [fork of the current conversation](/docs/en/sub-agents#fork-the-current-conversation), which would hand the subagent everything you've discussed so far. When the task depends on that history, fork the conversation instead of using `context: fork`.

The forked subagent can run in the [background](/docs/en/sub-agents#run-subagents-in-foreground-or-background): you keep working while it runs, and its result arrives in your conversation when it completes. Whether the subagent runs in the background depends on where you invoke the skill:

* **Interactive terminal session**: the subagent runs in the background by default
* **VS Code extension's chat panel or the Desktop app**: the subagent can run in the background or in the turn that invoked the skill

To make Claude Code wait for the result, set `background: false` in the frontmatter. Claude Code also waits in cases like these:

* With the `-p` flag or the Agent SDK
* When you set [`CLAUDE_CODE_DISABLE_BACKGROUND_TASKS`](/docs/en/env-vars) to `1`, which also turns off other background task features
* When you invoke a forked skill while an earlier invocation of the same skill is still running
* When a [session-scoped scheduled task](/docs/en/scheduled-tasks) fires with the skill as its prompt

When an agent in a [dynamic workflow](/docs/en/workflows) invokes a forked skill, that agent waits for and receives the result, even when the skill doesn't set `background: false`. Before v2.1.295, when the skill ran in the background, that agent didn't wait for it. The skill's result then arrived in your main conversation instead of reaching the agent.

A backgrounded fork also runs with the [narrower tool set that applies to background subagents](/docs/en/sub-agents#run-subagents-in-foreground-or-background): the skill's subagent is a regular agent type, so the exemption for subagents that fork the conversation doesn't cover it. If your skill's steps depend on a tool outside that set, set `background: false` to keep the full tool set.

A forked skill that runs in the background applies its edits outside your session's [checkpoints](/docs/en/checkpointing#subagent-edits-not-restored). After such a run, `/rewind` restores only the files Claude had already edited in your conversation. The skill's edits to other files stay, so use git to revert them.
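
A minimal sketch of a forked skill that Claude Code waits for, useful when your next step depends on its result. The skill name and steps are hypothetical:

```yaml theme={null}
---
# Hypothetical skill: name and steps are illustrative
name: rename-symbol
description: Rename a symbol across the codebase
context: fork
agent: general-purpose
# Wait for the result and keep the full tool set
background: false
---

Rename $0 to $1 across the codebase:

1. Find every definition and usage of $0
2. Update each one to $1
3. Run the tests and list the files you changed
```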

> [!WARNING]
>
> `context: fork` only makes sense for skills with explicit instructions. If your skill contains guidelines like "use these API conventions" without a task, the subagent receives the guidelines but no actionable prompt, and returns without meaningful output.
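
To use guidelines in a forked skill, pair them with a task. In this sketch, the skill name and the conventions are hypothetical; the point is that the body states both what to do and the rules to apply:

```yaml theme={null}
---
# Hypothetical skill: name and conventions are illustrative
name: check-api-conventions
description: Check API handlers against project conventions
context: fork
---

Check the API handlers in $ARGUMENTS against these conventions and report each violation with its file and line:

- Route names use plural nouns
- Error responses include a code and a message
```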

Skills and [subagents](/docs/en/sub-agents) work together in two directions:

| Approach | System prompt | Task | Also loads |
| :- | :- | :- | :- |
| Skill with `context: fork` | From agent type | SKILL.md content | CLAUDE.md, per the agent's [startup context](/docs/en/sub-agents#what-loads-at-startup) |
| Subagent with `skills` field | Subagent's markdown body | Claude's delegation message | Preloaded skills + CLAUDE.md, per the subagent's [startup context](/docs/en/sub-agents#what-loads-at-startup) |

With `context: fork`, you write the task in your skill and pick an agent type to execute it. The built-in Explore and Plan agents [start without CLAUDE.md and git status](/docs/en/sub-agents#what-loads-at-startup) to keep their context small. Put everything the task needs in your SKILL.md. A forked skill using `agent: Explore` starts with that content and the agent's own system prompt, and none of your CLAUDE.md files.

For the inverse, where you define a custom subagent that uses skills as reference material, see [Subagents](/docs/en/sub-agents#preload-skills-into-subagents).

#### Example: Research skill using Explore agent

This skill runs research in a forked Explore agent. The skill content becomes the task, and the agent provides tools optimized for codebase exploration:

```yaml theme={null}
---
name: deep-research
description: Research a topic thoroughly
context: fork
agent: Explore
---

Research $ARGUMENTS thoroughly:

1. Find relevant files using Glob and Grep
2. Read and analyze the code
3. Summarize findings with specific file references
```

When this skill runs:

1. A new isolated context is created
2. The subagent receives the skill content as its prompt (the "Research \$ARGUMENTS thoroughly" instructions)
3. The `agent` field determines the execution environment (model, tools, and permissions)
4. The subagent summarizes its results and returns them to your main conversation when it finishes

The `agent` field specifies which subagent configuration to use. Options include the built-in agents (`Explore`, `Plan`, `general-purpose`) and any custom subagent from `.claude/agents/`. If you omit the field, Claude Code uses `general-purpose`.
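
As a sketch of the custom case, this skill assumes you have already defined a hypothetical subagent named `security-reviewer` in `.claude/agents/`. The skill name and task are also illustrative:

```yaml theme={null}
---
# Hypothetical skill: name and task are illustrative
name: audit-module
description: Audit a module for security problems
context: fork
# Assumption: a subagent with this name exists in .claude/agents/
agent: security-reviewer
---

Audit $ARGUMENTS for input validation and authentication problems.
List each finding with its file, line, and a suggested fix.
```

The subagent definition supplies the system prompt, model, and tools, while the skill supplies the task.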

### Restrict Claude's skill access

By default, Claude can invoke any skill that doesn't have `disable-model-invocation: true` set. Invoking a skill that defines [`allowed-tools`](#pre-approve-tools-for-a-skill) grants Claude temporary access to those tools without per-use approval. Your [permission settings](/docs/en/permissions) still govern baseline approval behavior for all other tools. Claude Code ignores `allowed-tools` in a [skill from an MCP server](#skills-from-mcp-servers).

A few built-in commands are also available through the Skill tool, including `/init` and `/security-review`. Other built-in commands such as `/compact` aren't.

You can control which skills Claude invokes in these ways:

**Disable all skills** by denying the Skill tool in `/permissions`:

```text theme={null}
# Add to deny rules:
Skill
```

**Allow or deny specific skills** using [permission rules](/docs/en/permissions). Allow rules skip the prompt for the skills they name, but they don't limit Claude to those skills.

```text theme={null}
# Allow rules: skip the prompt
Skill(commit)
Skill(review-pr *)

# Deny specific skills
Skill(deploy *)
```

Use `Skill(name)` for an exact match and `Skill(name *)` for a prefix match with any arguments.

The table shows what a `deny` rule blocks beyond the name you write, by the kind of name in the rule.

| Your `deny` rule names | Example rule | Claude Code also blocks |
| :- | :- | :- |
| An alias | `Skill(review)` | The bundled `/code-review`, through its `/review` alias |
| An unqualified name | `Skill(deploy)` | A [nested skill](#where-skills-live) listed as `apps/web:deploy` |
| A [skill synced from claude.ai](#how-synced-skills-behave) | `Skill(anthropic-skills:deploy)` | That skill when Claude Desktop delivers it to a session as a plugin |
| The plugin form of a synced skill | `Skill(deploy:deploy)` | The synced skill |
| A skill in the [parameter form](/docs/en/permissions#match-by-input-parameter) | `Skill(skill:deploy)` | The skill under any name Claude calls it by, including its alias and display name |

Before v2.1.260, Claude Code didn't block a nested skill listed under its qualified name when the deny rule named only the unqualified name.

Claude Code matches an `allow` rule only against the skill's own name and the name in Claude's invocation. To approve a [synced skill](#how-synced-skills-behave) without a prompt, add an `allow` rule with the name its `Use skill` prompt shows. These examples use names in the [reserved `anthropic-skills` namespace](#names-reserved-for-synced-skills):

* `Skill(anthropic-skills:pdf)` approves the synced `pdf` skill
* `Skill(anthropic-skills *)` approves every synced skill in that namespace
* `Skill(anthropic *)` doesn't cover `anthropic-skills:pdf`, because a prefix outside the namespace doesn't match the names inside it

For a [skill from an MCP server](#skills-from-mcp-servers), [set a rule for its server](/docs/en/mcp#block-a-servers-skills-or-ask-first) instead. You can't skip its prompt with an `allow` rule for the skill's name.

**Hide individual skills** by adding `disable-model-invocation: true` to their frontmatter. This removes the skill from Claude's context entirely.

> [!NOTE]
>
> With `user-invocable: false`, you can't invoke the skill, but Claude still can. To keep Claude from invoking it through the Skill tool, set `disable-model-invocation: true`.

### Override skill visibility from settings

The `skillOverrides` setting controls skill visibility from your [settings](/docs/en/settings) instead of the skill's own frontmatter. Use it for skills whose SKILL.md you don't want to edit, such as ones checked into a shared project repo. The `/skills` menu writes it for you: highlight a skill and press `Space` to cycle states, then `Esc` to save to `.claude/settings.local.json`.

Each key is a skill name and each value is one of four states:

| Value | Listed to Claude | In `/` menu |
| :- | :- | :- |
| `"on"` | Name and description | Yes |
| `"name-only"` | Name only | Yes |
| `"user-invocable-only"` | Hidden | Yes |
| `"off"` | Hidden | Hidden |

The `/skills` menu labels the `"user-invocable-only"` state `user-only`.

In addition to the terminal `/` menu, `"off"` hides the skill from the command lists advertised to [Remote Control](/docs/en/remote-control) clients and to [Agent SDK](/docs/en/agent-sdk/skills#discover-available-commands) callers. Invoking a skill set to `"off"` by its full name returns the `skillOverrides` error instead of running it.

A skill that is absent from `skillOverrides` is treated as `"on"`. The example below collapses one skill to its name and turns another off entirely:

```json theme={null}
{
  "skillOverrides": {
    "legacy-context": "name-only",
    "deploy": "off"
  }
}
```

Some bundled skills have aliases, such as `checkup` for `/doctor`. If you set a `skillOverrides` entry under an alias in [managed settings](/docs/en/managed-settings) or in a file you pass with the `--settings` flag, Claude Code applies it to the skill behind the alias. An alias entry can only restrict a skill further, never make it more visible. If you also set an entry under the skill's own name in managed settings, that entry takes precedence. Before v2.1.260, Claude Code didn't apply an entry under an alias to the skill in any settings source.

In user, project, and local settings, Claude Code matches entries against skill names only. If you set an entry for `review` there, it applies to a skill named `review`, not to the bundled `/code-review` through its `/review` alias.

> [!NOTE]
>
> Skills from plugins installed from a marketplace aren't affected by `skillOverrides`. Manage those through `/plugin` instead.

### Find unused skills

Every skill in the [skill listing](#skill-descriptions-are-cut-short) adds to your context on every turn. Run `/skill-doctor` to see what each of your skills costs and how often it gets used, so you can decide which ones to turn off. In an interactive session, the report opens in the `/plugin` manager's **Stats** tab. In [non-interactive mode](/docs/en/headless) with `-p`, Claude Code prints it as text.

The report covers the skills in your session other than bundled skills and enterprise skills. It flags skills in the listing that have never been invoked and says where to turn them off. Start with the flagged skills that have the highest context cost. The report also lists plugins you haven't used recently.

`/skill-doctor` requires Claude Code v2.1.252 or later and isn't available in sessions that skip [feature-flag fetching](/docs/en/env-vars#features-that-need-feature-flag-fetching). If you run `/skill-doctor` over [Remote Control](/docs/en/remote-control) from your phone or browser, Claude Code replies [`Skill usage reports are not available on this connection.`](/docs/en/errors#skill-usage-reports-are-not-available-on-this-connection) instead. Run `/skill-doctor` in the terminal on the machine where the session is running.

## Evaluate and iterate on a skill

Seeing a skill trigger tells you Claude found it, not that it did what you intended. To know a skill is working, measure separately whether Claude invokes it on the prompts it should, and whether the output matches what you expect when it does.

The check for both is a baseline comparison. Collect a few realistic prompts, run each one in a fresh session with the skill available and again with it turned off, and compare the results. A fresh session matters because leftover context from authoring the skill can mask gaps in the written instructions.

How you turn the skill off for the second run depends on where it comes from:

* **Personal or project skill**: set it to `"off"` in [`skillOverrides`](#override-skill-visibility-from-settings).
* **Skill that a plugin provides**: use [`claude plugin eval`](/docs/en/plugin-evals#the-no-plugin-baseline), which repeats each run with no plugin loaded.

Two tools automate the baseline comparison. For a skill that ships in a [plugin](/docs/en/plugins/overview), [`claude plugin eval`](/docs/en/plugin-evals) runs each prompt in an isolated session with and without the plugin, scores it with graders you define or that it writes for you, and exits non-zero below a threshold so you can gate CI on it. For iterating on a single skill inside a Claude Code conversation, the skill-creator plugin below runs a similar loop with its own `evals/evals.json` format. The two formats aren't interchangeable.

### Run evals with skill-creator

The [`skill-creator` plugin](https://github.com/anthropics/claude-plugins-official/tree/main/plugins/skill-creator) automates the comparison loop inside Claude Code. In the VS Code extension or the desktop app, install it from the official marketplace by following [Install a plugin](/docs/en/plugins/install#install-a-plugin). In a terminal, start Claude Code by running `claude`, then enter this at its prompt:

```text theme={null}
/plugin install skill-creator@claude-plugins-official
```

If the install fails, match the message Claude Code reports:

* `Marketplace "claude-plugins-official" not found`: add the marketplace with `/plugin marketplace add anthropics/claude-plugins-official`, then retry the install.
* `Plugin "<name>" not found in marketplace "claude-plugins-official"`: your local copy of the marketplace catalog may be out of date. Refresh it with `/plugin marketplace update claude-plugins-official`, then retry the install. If the retry prints the same message, see [Plugin not found in marketplace](/docs/en/plugins/troubleshooting#plugin-not-found-in-marketplace).

If the install summary reports `Run /reload-plugins to apply.`, Claude Code then runs that reload for you. If the reload warns that your next message would re-read the conversation, run `/reload-plugins --force` to make the plugin's skills available in the current session. Then ask Claude to evaluate an existing skill, for example `evaluate my summarize-changes skill with skill-creator`. The plugin walks you through writing test cases and runs the loop:

* **Test cases**: stores prompts, input files, and expected behavior in `evals/evals.json` inside the skill directory
* **Isolated runs**: spawns a [subagent](/docs/en/sub-agents) per test case so each run starts with a clean context, and records token count and duration
* **Grading**: checks each assertion against the output and writes pass or fail with evidence to `grading.json`
* **Benchmark**: aggregates pass rate, time, and tokens for with-skill versus without-skill into `benchmark.json` so you can compare the pass-rate improvement against the token and time overhead
* **Version comparison**: runs a blind A/B between two versions of the skill so you can confirm an edit is an improvement before committing it
* **Description tuning**: generates should-trigger and should-not-trigger prompts, measures the hit rate, and proposes description edits when the skill activates on the wrong requests
* **Review viewer**: opens an HTML report where you inspect each output and record qualitative feedback that the next iteration reads
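
The arithmetic behind the benchmark step can be sketched in a few lines. This is a minimal sketch, not the plugin's code: the `Run` record, its fields, and the function name are hypothetical and don't reflect the `benchmark.json` schema.

```python
from dataclasses import dataclass
from statistics import fmean


@dataclass
class Run:
    """Hypothetical record for one run; not the benchmark.json schema."""

    passed: bool
    tokens: int
    seconds: float


def compare(with_skill: list[Run], without_skill: list[Run]) -> dict[str, float]:
    """Return the with-skill average minus the without-skill average per metric."""

    def delta(metric) -> float:
        return fmean(map(metric, with_skill)) - fmean(map(metric, without_skill))

    return {
        "pass_rate": delta(lambda run: float(run.passed)),  # positive is a gain
        "tokens": delta(lambda run: run.tokens),  # positive is overhead
        "seconds": delta(lambda run: run.seconds),  # positive is overhead
    }
```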

For the eval file format and the full iteration workflow, see [Evaluating skill output quality](https://agentskills.io/skill-creation/evaluating-skills) on agentskills.io. For background on the benchmark and comparison modes, see the [skill-creator announcement](https://claude.com/blog/improving-skill-creator-test-measure-and-refine-agent-skills).

## Share skills

Choose how to distribute a skill based on who needs it:

* **Project skills**: commit `.claude/skills/` to version control
* **Plugins**: create a `skills/` directory in your [plugin](/docs/en/plugins/overview)
* **Managed**: deploy organization-wide through [managed settings](/docs/en/managed-settings)
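
Promoting a project skill to a plugin is mostly a folder copy. This is a minimal sketch, assuming the plugin's `skills/` directory sits at the plugin root and uses the same `<name>/SKILL.md` layout as `.claude/skills/`; the function name is hypothetical.

```python
import shutil
from pathlib import Path


def copy_skill_to_plugin(project: Path, plugin: Path, name: str) -> Path:
    """Hypothetical helper: copy one project skill into a plugin directory."""
    source = project / ".claude" / "skills" / name
    if not (source / "SKILL.md").is_file():
        raise FileNotFoundError(f"no SKILL.md in {source}")
    # Assumption: plugin skills live at <plugin root>/skills/<name>/.
    target = plugin / "skills" / name
    # Creates missing parents and raises FileExistsError if target exists.
    shutil.copytree(source, target)
    return target
```

Copying the whole folder keeps any supporting files next to `SKILL.md`.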

## Troubleshooting

### Skill not triggering

If Claude doesn't use your skill when expected:

1. Check that the description includes keywords users would naturally say
2. Ask Claude `What skills are available?` and verify that the skill appears in the answer
3. Try rephrasing your request to match the description more closely
4. Invoke it directly with `/skill-name` if the skill is user-invocable
5. If `/skill-name` isn't recognized either, check whether Claude Code [refused the skill's name](#characters-a-skill-name-cant-hold)
6. If the skill sets the `paths` field, see [Skill paths don't match](#skill-paths-dont-match)

If the frontmatter YAML is malformed, Claude Code loads the skill body with empty metadata, so `/skill-name` still works but Claude can't match against your `description`. Run with `--debug` to see the parse error.
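
One way frontmatter becomes malformed is an unquoted value that contains a colon followed by a space, which strict YAML parsers reject. This minimal sketch flags only that case with a text heuristic rather than a YAML parser. `risky_lines` is a hypothetical name, and Claude Code's own parser may treat these lines differently.

```python
import re


def risky_lines(skill_md: str) -> list[str]:
    """Hypothetical heuristic: top-level frontmatter lines that likely need quotes."""
    lines = skill_md.splitlines()
    if not lines or lines[0] != "---" or "---" not in lines[1:]:
        return []  # no delimited frontmatter block to inspect
    risky = []
    for line in lines[1 : lines.index("---", 1)]:
        match = re.match(r"[\w-]+:\s+(.*)", line)
        if not match:
            continue
        value = match.group(1)
        # Skip quoted, flow, and block values; only plain scalars are checked.
        plain = not value.startswith(('"', "'", "[", "{", "|", ">"))
        if plain and ": " in value:
            risky.append(line)
    return risky


broken = "---\ndescription: Use when: deploying\n---\nBody\n"
print(risky_lines(broken))  # ['description: Use when: deploying']
```

Quoting the value, as in `description: "Use when: deploying"`, makes the line valid YAML.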

If the skill ships in a plugin, you can measure how often it triggers across realistic prompts rather than checking one at a time: write an eval case with a [`tool_used: Skill` grader](/docs/en/plugin-evals#create-your-first-eval-suite) and run it with `claude plugin eval` after each description change.

To find `SKILL.md` files whose frontmatter doesn't parse, run [`claude plugin validate`](/docs/en/plugins/cli-reference#validate-a-directory) on the skills directory: `claude plugin validate .claude/skills` for project skills, or `claude plugin validate ~/.claude/skills` for personal skills. This requires Claude Code v2.1.233 or later.

### Skill paths don't match

If a skill that sets the `paths` field doesn't activate, check that its patterns are relative to your [primary working directory](/docs/en/permissions#working-directories) and that the files Claude reads, edits, or writes are inside that directory. Run these checks against Claude's current directory instead when:

* A subagent from the Agent tool or from a workflow works on the files
* You're outside a Git repository
* Claude ran `cd` into a directory you added outside your primary one, or into a nested repository or worktree
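
Both checks depend on which directory is the base. This minimal sketch shows how the same pattern can match from one base and miss from another. It substitutes Python's `fnmatch` for Claude Code's glob matcher, so wildcard rules may differ (here `*` also crosses `/`); `would_match` and the paths are hypothetical.

```python
from fnmatch import fnmatchcase
from pathlib import Path


def would_match(file: Path, base: Path, patterns: list[str]) -> bool:
    """Hypothetical check: is file inside base and matched by a relative pattern?"""
    try:
        relative = file.resolve().relative_to(base.resolve())
    except ValueError:
        return False  # file is outside the base directory
    # Assumption: fnmatch stands in for Claude Code's matcher.
    return any(fnmatchcase(relative.as_posix(), p) for p in patterns)


patterns = ["src/*.py"]
print(would_match(Path("/repo/src/app.py"), Path("/repo"), patterns))  # True
print(would_match(Path("/repo/src/app.py"), Path("/repo/src"), patterns))  # False
print(would_match(Path("/repo-wt/src/app.py"), Path("/repo"), patterns))  # False
```

The second call misses because the relative path is `app.py`, and the third misses because the file is outside the base.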

To have the skill activate for files in a sibling git worktree, start Claude Code in that worktree or [move the session there with `/cd`](/docs/en/permissions#move-the-session-to-another-directory). If you add the worktree with `/add-dir`, also ask Claude to `cd` there.

### Skill triggers too often

If Claude uses your skill when you don't want it:

1. Make the description more specific about when the skill applies
2. Add `disable-model-invocation: true` to the frontmatter if you only want to invoke the skill manually
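
To apply the second step across several skills, you can edit the frontmatter as text. This is a minimal sketch, assuming the frontmatter sits between `---` lines at the top of the file; `make_manual_only` is a hypothetical name.

```python
KEY = "disable-model-invocation"


def make_manual_only(skill_md: str) -> str:
    """Hypothetical helper: set the flag to true, replacing any existing value."""
    lines = skill_md.splitlines(keepends=True)
    if not lines or lines[0].strip() != "---":
        return f"---\n{KEY}: true\n---\n{skill_md}"  # no frontmatter yet
    # Raises ValueError if the closing delimiter is missing.
    end = [line.strip() for line in lines].index("---", 1)
    kept = [line for line in lines[1:end] if not line.startswith(f"{KEY}:")]
    return "".join([lines[0], *kept, f"{KEY}: true\n", *lines[end:]])
```

Because any existing value is removed first, running the function twice gives the same result as running it once.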

### Claude stops following a skill

When Claude follows a skill in its first response and stops following it later, the fix depends on what it skipped or whether the conversation was compacted:

* **Claude skipped a rule that must hold every time**: move the rule into a [hook](/docs/en/hooks-guide) in a [settings file](/docs/en/hooks#hook-locations) or a plugin's `hooks/hooks.json`. Claude Code runs that hook when its event occurs, such as before a file edit, whether or not Claude is following the skill.
* **Claude skipped guidance it should apply with judgment**: word the guidance so it applies to the whole task, for example "Run the tests after every edit" rather than "Run the tests". Claude Code adds the skill's content to the conversation when the skill is invoked and [doesn't re-read the file](#skill-content-lifecycle) on later turns.
* **The conversation was compacted**: invoke the skill again to restore its full content. After [compaction](/docs/en/how-claude-code-works#when-context-fills-up), Claude Code [can keep only the start of an invoked skill](#skill-content-lifecycle), so put the most important instructions near the top of `SKILL.md`.
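
For the first case, a rule such as "never edit files under `migrations`" can move from the skill into a hook script. This is a minimal sketch, assuming the hook receives the event as JSON on stdin with the target at `tool_input.file_path`, and that exit code 2 blocks the tool call; confirm both in the [hooks reference](/docs/en/hooks). The rule, the directory name, and the function name are hypothetical.

```python
import json
import sys
from pathlib import PurePath
from typing import Optional


def violation(event: dict, protected: str) -> Optional[str]:
    """Hypothetical rule: return a reason if the path is under the protected name."""
    # Assumption: the target path arrives at tool_input.file_path.
    path = event.get("tool_input", {}).get("file_path", "")
    if protected in PurePath(path).parts[:-1]:
        return f"Edits under {protected}/ are not allowed: {path}"
    return None


# The protected directory name is passed as the first argument.
if __name__ == "__main__" and len(sys.argv) > 1:
    reason = violation(json.load(sys.stdin), sys.argv[1])
    if reason:
        print(reason, file=sys.stderr)
        sys.exit(2)  # assumption: exit code 2 blocks the tool call
```

You could register it for the `PreToolUse` event with the matcher `Edit|Write` and a command such as `python3 .claude/hooks/protect_dir.py migrations`, where the script path is hypothetical.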

### Skill descriptions are cut short

Claude Code loads a listing of skill names and descriptions into context so Claude knows what's available. The listing has a character budget, which defaults to 1% of the model's context window. It always contains every skill name, but when it overflows the budget, Claude Code drops descriptions, starting with the skills you invoke least, so the skills you use most keep their full text. A dropped description takes with it the keywords Claude needs to match your request.
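
The drop order can be modeled as a simple loop. This is a minimal sketch of the described behavior, not Claude Code's implementation: it assumes the size is the plain sum of name and description lengths and that usage is a single invocation count. `fit_listing` and the sample skills are hypothetical.

```python
def fit_listing(skills: list[tuple[str, str, int]], budget: int) -> dict[str, str]:
    """Hypothetical model. Each skill is (name, description, invocation count)."""
    listing = {name: description for name, description, _ in skills}
    # Assumption: size ignores separators and other formatting overhead.
    size = sum(len(name) + len(text) for name, text in listing.items())
    for name, description, _ in sorted(skills, key=lambda skill: skill[2]):
        if size <= budget:
            break
        listing[name] = ""  # the name stays, the description goes
        size -= len(description)
    return listing


skills = [("deploy", "x" * 40, 9), ("lint", "y" * 40, 1), ("docs", "z" * 40, 3)]
fitted = fit_listing(skills, budget=100)
print([name for name, text in fitted.items() if not text])  # ['lint']
```

The sample listing is 134 characters, so dropping the least-used description brings it to 94 and the loop stops.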

Run `/doctor` for an estimate of the listing's context cost and its biggest contributors. To find skills worth turning off, run [`/skill-doctor`](#find-unused-skills). When the listing exceeds its budget, Claude Code also writes a warning to the debug log, visible with [`--debug`](/docs/en/cli-reference#cli-flags).

The Skills row in `/context` reports the size of the listing after the budget is applied, so it matches what the model receives. Before v2.1.196, the row counted the full text of every description and could show a value several times larger than the configured budget.

To raise the budget, set the [`skillListingBudgetFraction`](/docs/en/settings-reference#skilllistingbudgetfraction) setting (for example, `0.02` for 2%), or set the `SLASH_COMMAND_TOOL_CHAR_BUDGET` environment variable to a fixed character count. To free budget for other skills, set low-priority entries to `"name-only"` in [`skillOverrides`](#override-skill-visibility-from-settings) so they're listed without a description.

You can also trim the `description` and `when_to_use` text at the source. Put the key use case first, since each entry's combined text is capped at 1,536 characters regardless of budget. The cap is configurable with [`skillListingMaxDescChars`](/docs/en/settings-reference#skilllistingmaxdescchars).
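
These adjustments can be scripted against a settings file. This is a minimal sketch: the file is JSON, and `skillOverrides` maps a skill name to its value. The function name is hypothetical.

```python
import json
from pathlib import Path


def tune_listing(path: Path, fraction: float, name_only: list[str]) -> dict:
    """Hypothetical helper: update both settings and keep every other key."""
    settings = json.loads(path.read_text(encoding="utf-8")) if path.exists() else {}
    settings["skillListingBudgetFraction"] = fraction
    # skillOverrides is an object keyed by skill name.
    overrides = settings.setdefault("skillOverrides", {})
    overrides.update(dict.fromkeys(name_only, "name-only"))
    path.parent.mkdir(parents=True, exist_ok=True)
    path.write_text(json.dumps(settings, indent=2) + "\n", encoding="utf-8")
    return settings
```

For example, `tune_listing(Path(".claude/settings.json"), 0.02, ["legacy-report"])` would set the budget to 2% and list a hypothetical `legacy-report` skill by name only.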

### Angle brackets in a skill description show as `&lt;` and `&gt;`

Claude Code displays `<` and `>` in the `description` and `when_to_use` fields as `&lt;` and `&gt;`. To show a placeholder such as `<branch>`, use square brackets or [`argument-hint`](#frontmatter-reference):

* **Square brackets**: replace `<branch>` with `[branch]`, which displays as typed
* **`argument-hint`**: move the placeholder to a new `argument-hint: <branch>` line. The hint shows after the command name. If you also upload the skill to claude.ai or the Skills API, first [check whether `argument-hint` is accepted there](#using-skill-frontmatter-outside-claude-code).
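
The square-bracket option is a mechanical substitution. This is a minimal sketch, assuming placeholders contain no whitespace; `to_square_brackets` is a hypothetical name.

```python
import re


def to_square_brackets(text: str) -> str:
    """Hypothetical helper: rewrite <word> placeholders as [word]."""
    # Assumption: placeholders have no whitespace, so "a < b" is left alone.
    return re.sub(r"<([^<>\s]+)>", r"[\1]", text)


print(to_square_brackets("Compare HEAD with <branch>"))  # Compare HEAD with [branch]
```

If the rewritten value starts with `[`, quote it so YAML doesn't read it as the start of a list.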

### Personal skills disappeared

If skill folders you created in `~/.claude/skills/` are gone, look in `~/.claude/skills/.trash/`.

Before v2.1.280, if `~/.claude/skills/` contained a file named `manifest.json`, Claude Code moved the skill folders listed in that file into a timestamped folder under `~/.claude/skills/.trash/`, and those skills stopped loading.

> [!TIP]
>
> To restore a skill, move its folder from the timestamped folder back into `~/.claude/skills/`. Do this before Claude Code [deletes it](/docs/en/claude-directory#cleaned-up-automatically).
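
The restore step can be scripted so that it never overwrites a skill you've since recreated. This is a minimal sketch that takes the name of the timestamped folder holding the skill; `restore_skill` is a hypothetical name.

```python
import shutil
from pathlib import Path


def restore_skill(name: str, folder: str, skills_dir: Path) -> Path:
    """Hypothetical helper: move the trashed copy back into skills_dir."""
    trash = skills_dir / ".trash" / folder
    source = trash / name
    if not source.is_dir():
        raise FileNotFoundError(f"{name} not found under {trash}")
    target = skills_dir / name
    if target.exists():
        raise FileExistsError(f"{target} already exists")
    shutil.move(str(source), str(target))
    return target
```

For example, `restore_skill("deploy", "<timestamped-folder>", Path.home() / ".claude" / "skills")` would restore a personal skill named `deploy`.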

## Related resources

* **[Debug your configuration](/docs/en/debug-your-config)**: diagnose why a skill isn't appearing or triggering
* **[Evaluating skill output quality](https://agentskills.io/skill-creation/evaluating-skills)**: the eval file format and iteration workflow on agentskills.io
* **[Skill authoring best practices](https://platform.claude.com/docs/en/agents-and-tools/agent-skills/best-practices)**: writing guidance that applies across Claude products
* **[Subagents](/docs/en/sub-agents)**: delegate tasks to specialized agents
* **[Plugins](/docs/en/plugins/overview)**: package and distribute skills with other extensions
* **[Hooks](/docs/en/hooks)**: automate workflows around tool events
* **[Memory](/docs/en/memory)**: manage CLAUDE.md files for persistent context
* **[Commands](/docs/en/commands)**: reference for built-in commands and bundled skills
* **[Permissions](/docs/en/permissions)**: control tool and skill access
* **[Claude Tag skills](https://claude.com/docs/claude-tag/admins/skills-repo)**: project skills committed to a repo also load when that repo is used in a Claude Tag channel