# Create custom subagents
Source: https://code.claude.com/docs/en/sub-agents

Create and use specialized AI subagents in Claude Code for task-specific workflows and improved context management.

Subagents are specialized AI assistants that handle specific types of tasks. Use one when a side task would flood your main conversation with search results, logs, or file contents you won't reference again: the subagent does that work in its own context and returns only the summary. Define a custom subagent when you keep spawning the same kind of worker with the same instructions.

Each subagent runs in its own context window with a custom system prompt, specific tool access, and your [permission rules](/docs/en/permissions). It also sends its own requests, which count toward the same [usage limits](/docs/en/costs#plan-usage-breakdown) as your main conversation. To see how a subagent saves context, open the [context window visualization](/docs/en/context-window).

> [!NOTE]
>
> Subagents work within a single session. To work across several sessions, see [Run agents in parallel](/docs/en/agents).

Claude uses each subagent's description to decide when to delegate tasks. Write a clear one, and keep it short because descriptions take up context.

When the combined descriptions of your subagents, excluding the built-in ones, exceed 15,000 tokens, Claude Code shows a [warning](/docs/en/errors#agent-descriptions-are-over-the-15000-token-limit). To get under the limit, trim the `description` fields and move detail into each subagent's system prompt, which loads only when that subagent runs.
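
To get a rough sense of how close a directory is to that limit, you can total the description text yourself. This is a minimal sketch: `estimate_description_tokens` is a hypothetical helper, and it uses about 2.5 characters per token, the rough ratio on the current tokenizer.

```bash
# Hypothetical helper: rough token estimate for descriptions under a directory.
# About 2.5 characters per token on the current tokenizer; real tokenization differs.
# Counts only single-line values on lines that start with "description:".
estimate_description_tokens() {
  find "$1" -name '*.md' -exec sed -n 's/^description: *//p' {} + |
    awk '{ chars += length($0) } END { printf "%d\n", chars / 2.5 }'
}
```

Run it once per location, for example `estimate_description_tokens ~/.claude/agents`, and add the results.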

## Built-in subagents

Claude Code includes built-in subagents that Claude automatically uses when appropriate. Each inherits the parent conversation's permission rules; most run with a restricted tool set.

Explore and Plan start without your CLAUDE.md files and the git status snapshot to keep research fast and inexpensive. For the full breakdown of what reaches a subagent, see [what loads at startup](#what-loads-at-startup).

> [tab] Explore
>
> A fast agent optimized for searching and analyzing codebases.
>
> * **Model**: the [parent conversation's](#which-model-a-nested-subagent-runs-on) model. When the parent conversation runs Fable, Explore either runs on Opus or stays on Fable, depending on how you connect:
>   * With a Claude subscription, an Anthropic Console account, or an [LLM gateway](/docs/en/llm-gateway) reached through `ANTHROPIC_BASE_URL`, Explore runs on the Opus model that the [`opus` alias](/docs/en/model-config#model-aliases) resolves to.
>   * On Amazon Bedrock, Google Cloud's Agent Platform, Microsoft Foundry, [Claude Platform on AWS](/docs/en/claude-platform-on-aws), or a [Claude apps gateway](/docs/en/claude-apps-gateway), Explore stays on Fable.
> * **Tools**: includes Bash and MCP tools; excludes Edit, Write, and NotebookEdit
> * **Purpose**: file discovery, code search, codebase exploration
>
> A [user or project subagent](#choose-the-subagent-scope) named `Explore` overrides the built-in and keeps its own `model` field, so define one with `model: haiku` to run exploration on a lower-cost model. On a self-hosted runner with [`--trust-workspace false`](/docs/en/self-hosted-environments-reference#runner-cli-flags), Claude Code v2.1.349 and later ignore a project subagent that has a built-in name. To force one model onto every subagent, Explore included, see [Run every subagent on one model](#run-every-subagent-on-one-model).
>
> Claude delegates to Explore when it needs to search or understand a codebase without making changes. This keeps exploration results out of your main conversation context.
>
> When invoking Explore, Claude specifies a thoroughness level: **quick** for targeted lookups, **medium** for balanced exploration, or **very thorough** for comprehensive analysis.

> [tab] Plan
>
> A planning agent Claude can use during [plan mode](/docs/en/permission-modes#analyze-before-you-edit-with-plan-mode) to design an implementation.
>
> * **Model**: inherits from the [parent conversation](#which-model-a-nested-subagent-runs-on), unless you set `CLAUDE_CODE_SUBAGENT_MODEL` and [force it onto every subagent](#run-every-subagent-on-one-model)
> * **Tools**: includes Bash and MCP tools; excludes Edit, Write, and NotebookEdit
> * **Purpose**: designing implementation plans

> [tab] General-purpose
>
> A capable agent for complex, multi-step tasks that require both exploration and action.
>
> * **Model**: the parent conversation's model by default, following the [model order](#choose-a-model)
> * **Tools**: every tool [available to subagents](#available-tools)
> * **Purpose**: complex research, multi-step operations, code modifications
>
> Claude delegates to general-purpose when the task requires both exploration and modification, complex reasoning to interpret results, or multiple dependent steps.

> [tab] Other
>
> Claude Code includes additional helper agents for specific tasks.
>
> | Agent | Model | When Claude uses it |
> | :- | :- | :- |
> | claude | None of its own; follows the [model order](#choose-a-model) when Claude spawns it as a subagent | When a task doesn't fit a more specialized agent. This catch-all has every tool [available to subagents](#available-tools). It's also the default agent for a dispatched [background session](/docs/en/agent-view), where [the permission mode it starts in](/docs/en/agent-view#permission-mode-model-and-effort) depends on how the session was started |
> | statusline-setup | Sonnet | When you run `/statusline` to configure your status line |
> | claude-code-guide | Haiku. If the [default Haiku](/docs/en/model-config#model-aliases) isn't available in your cloud provider account or [LLM gateway](/docs/en/llm-gateway) and you haven't [pinned one](/docs/en/model-config#pin-models-for-third-party-deployments), the agent can switch to the value of [`CLAUDE_CODE_SUBAGENT_MODEL`](#choose-a-model), or else to your conversation's model | When you ask questions about Claude Code features |
> | web-fetch | Haiku, or the model of the conversation that starts it [when it can't use Haiku](/docs/en/tools-reference#which-model-the-web-fetch-subagent-runs-on) | When Claude reads a web page in a [session that uses this subagent](/docs/en/tools-reference#web-fetch-subagent) |
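
Overriding the built-in Explore agent with a lower-cost model could look like this minimal sketch. The `name: Explore` and `model: haiku` fields come from the Explore description; the helper name, filename, tool list, description, and prompt are illustrative assumptions.

```bash
# Hypothetical helper: write an Explore override into the given agents directory.
# The filename, description, tools, and prompt are illustrative assumptions.
write_explore_override() {
  mkdir -p "$1"
  cat > "$1/explore.md" <<'EOF'
---
name: Explore
description: Searches and analyzes a codebase without making changes
tools: Read, Grep, Glob
model: haiku
---

Find the files and code relevant to the request and return a concise summary.
EOF
}
```

Call `write_explore_override ~/.claude/agents` for a user-level override or `write_explore_override .claude/agents` for a project-level one.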

Built-in subagents are registered by default in interactive sessions. You can restrict them with a deny rule or an environment variable:

* To stop Claude from starting a specific built-in subagent with the [Agent tool](/docs/en/tools-reference#agent-tool-behavior), add a deny rule as shown in [Disable specific subagents](#disable-specific-subagents).
* To stop Claude from using the Agent tool to start these built-in subagents or your custom subagents, add the tool name `Agent` to the [`permissions.deny`](/docs/en/permissions#tool-specific-permission-rules) array.
* To remove only the built-in `Explore` and `Plan` subagents, set [`CLAUDE_CODE_DISABLE_EXPLORE_PLAN_AGENTS=1`](/docs/en/env-vars). Claude reads and explores files directly instead of delegating to them. Requires Claude Code v2.1.198 or later.
* In [non-interactive mode](/docs/en/headless) and the [Agent SDK](/docs/en/agent-sdk/overview), set [`CLAUDE_AGENT_SDK_DISABLE_BUILTIN_AGENTS=1`](/docs/en/env-vars) to remove all built-in types and supply only your own.
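
The last three options can be sketched as shell helpers. The variable names and the `Agent` deny entry come from the list; the function names are hypothetical, and the JSON is meant to be merged into an existing settings file rather than replace it.

```bash
# Hypothetical helper: print a settings fragment that denies the Agent tool.
print_deny_agent_settings() {
  cat <<'EOF'
{
  "permissions": {
    "deny": ["Agent"]
  }
}
EOF
}

# Hypothetical wrapper: start a session without the Explore and Plan subagents.
claude_without_explore_plan() {
  CLAUDE_CODE_DISABLE_EXPLORE_PLAN_AGENTS=1 claude "$@"
}

# Hypothetical wrapper: non-interactive run with all built-in types removed.
claude_custom_agents_only() {
  CLAUDE_AGENT_SDK_DISABLE_BUILTIN_AGENTS=1 claude -p "$@"
}
```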

An Agent tool call that omits `subagent_type` fails with [`subagent_type is required`](/docs/en/errors#subagent-type-is-required) when the session has no `general-purpose` subagent to fall back on.

Beyond these built-in subagents, you can create your own with custom prompts, tool restrictions, permission modes, hooks, and skills.

## Quickstart: create your first subagent

Subagents are Markdown files with YAML frontmatter. To create one, ask Claude to write it for you, or [write the file yourself](#write-subagent-files).

This walkthrough creates a user-level subagent that reviews code and suggests improvements.

**1. Ask Claude to create the subagent**

In Claude Code, describe the subagent you want and where to save it:

```text wrap theme={null}
Create a personal code-improver subagent in ~/.claude/agents/ that scans
files and suggests improvements for readability, performance, and best
practices. It should explain each issue, show the current code, and
provide an improved version. Make it read-only and have it use Sonnet.
```

Claude writes the file with a `name`, a `description`, a `tools` list, a `model`, and a system prompt.

**2. Review the file**

Open `~/.claude/agents/code-improver.md` and confirm the frontmatter matches what you asked for. The result looks like this:

```markdown theme={null}
---
name: code-improver
description: Scans files and suggests improvements for readability, performance, and best practices. Use after writing or modifying code.
tools: Read, Grep, Glob
model: sonnet
---

You are a code improvement specialist. For each issue you find, explain
the problem, show the current code, and provide an improved version.
```

Because the file lives in `~/.claude/agents/`, the subagent is available in every project on your machine. To scope it to one project instead, move it to that project's `.claude/agents/` directory. [Choose the subagent scope](#choose-the-subagent-scope) compares the two.
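
The move itself is a single file operation. This minimal sketch uses a hypothetical `scope_to_project` helper that also creates the target directory if it's missing.

```bash
# Hypothetical helper: move a subagent file into a project's agents directory.
# $1 = path to the subagent file, $2 = project root
scope_to_project() {
  mkdir -p "$2/.claude/agents"
  mv "$1" "$2/.claude/agents/"
}
```

From the project root, run `scope_to_project ~/.claude/agents/code-improver.md .`.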

**3. Try it out**

Ask Claude to delegate to the new subagent:

```text wrap theme={null}
Use the code-improver agent to suggest improvements in this project
```

Claude delegates to your new subagent, which scans the codebase and returns improvement suggestions. In the transcript, the delegation appears as a tool call row showing the subagent's name followed by a short task description, such as `code-improver(Suggest code improvements)`.

If Claude can't find the new subagent, restart Claude Code and try again.

> [!NOTE]
>
> Running `/agents` prints a reminder to ask Claude or edit `.claude/agents/` and `~/.claude/agents/` directly.
> On Claude Code v2.1.197 and earlier, `/agents` opens an interactive wizard with a **Running** tab that lists live subagents and a **Library** tab for creating, editing, and deleting them.

## Configure subagents

A subagent's file location determines who it's available to, and its frontmatter determines what it can do.

### Choose the subagent scope

Where you define a subagent sets its scope. When multiple subagents share the same name, Claude Code uses the one from the highest-priority location.

| Location | Scope | Priority | How to create |
| :- | :- | :- | :- |
| Managed settings | Organization-wide | 1 (highest) | Deployed via [managed settings](/docs/en/settings) |
| `--agents` CLI flag | Current session | 2 | Pass JSON when launching Claude Code |
| `.claude/agents/` | Current project | 3 | Ask Claude, or create the file manually |
| `~/.claude/agents/` | All your projects | 4 | Ask Claude, or create the file manually |
| Plugin's `agents/` directory | Where plugin is enabled | 5 (lowest) | Installed with [plugins](/docs/en/plugins/overview) |

**Project subagents** (`.claude/agents/`) are ideal for subagents specific to a codebase. Check them into version control so your team can use and improve them collaboratively.

Claude Code discovers project subagents by walking up from the current working directory and scanning every `.claude/agents/` between there and the repository root. When more than one of these nested directories defines the same `name`, Claude Code uses the definition closest to the working directory.
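
The closest-wins lookup can be sketched as follows. This isn't Claude Code's implementation: `find_closest_agent` is hypothetical, and it assumes a `.git` entry marks the repository root and that names are written unquoted as `name: value`.

```bash
# Hypothetical helper: print the closest project definition of a subagent.
# $1 = subagent name, $2 = starting directory
find_closest_agent() {
  dir=$(cd "$2" && pwd)
  while :; do
    if [ -d "$dir/.claude/agents" ]; then
      # Assumption: the name appears unquoted on its own line.
      match=$(grep -rlxF "name: $1" "$dir/.claude/agents" | head -n 1) || true
      if [ -n "$match" ]; then
        printf '%s\n' "$match"
        return 0
      fi
    fi
    # Assumption: .git marks the repository root, where the walk stops.
    if [ -e "$dir/.git" ] || [ "$dir" = "/" ]; then
      return 1
    fi
    dir=$(dirname "$dir")
  done
}
```

Because the walk starts at the working directory and returns on the first match, a definition in a subdirectory shadows one at the repository root.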

When you add a directory with `--add-dir` or `/add-dir`, Claude Code also loads its `.claude/agents/` folder, alongside your project subagents. See [Additional directories](/docs/en/permissions#additional-directories-grant-file-access-not-configuration) for which other configuration types load from `--add-dir`. To share subagents across projects without `--add-dir`, use `~/.claude/agents/` or a [plugin](/docs/en/plugins/overview).

**User subagents** (`~/.claude/agents/`) are personal subagents available in all your projects.

Claude Code scans `.claude/agents/` and `~/.claude/agents/` recursively, so you can organize definitions into subfolders such as `agents/review/` or `agents/research/`. The subdirectory path doesn't affect how a subagent is identified or invoked, because identity comes only from the `name` frontmatter field.

> [!NOTE]
>
> Keep `name` values unique across subfolders. If two files under the same `.claude/agents/` directory declare the same name, Claude Code loads only one of them. The [`/doctor`](/docs/en/commands#all-commands) setup checkup reports files in the same directory that share a name and proposes renaming or removing all but one.
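
Outside a session, a quick check for duplicate names might look like this minimal sketch. `duplicate_agent_names` is a hypothetical helper that assumes unquoted, single-line `name:` fields.

```bash
# Hypothetical helper: print each name declared by more than one file.
# Assumption: names are unquoted and appear on lines starting with "name:".
duplicate_agent_names() {
  find "$1" -name '*.md' -exec sed -n 's/^name: *//p' {} + | sort | uniq -d
}
```

If `duplicate_agent_names .claude/agents` prints nothing, it found no repeated names.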

Plugin `agents/` directories are also scanned recursively. Unlike project and user scopes, a subfolder inside a plugin's `agents/` directory becomes part of the [scoped identifier](#invoke-subagents-explicitly): a file at `agents/review/security.md` in plugin `my-plugin` registers as `my-plugin:review:security`.
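
The mapping from path to identifier can be sketched as follows. `plugin_agent_id` is hypothetical, and it assumes the agent's `name` matches its filename, as in the example.

```bash
# Hypothetical helper: derive a scoped identifier from a plugin agent's path.
# Assumption: the agent's name matches its filename without ".md".
plugin_agent_id() {
  rel=${2#agents/}   # drop the leading agents/ directory
  rel=${rel%.md}     # drop the extension
  printf '%s:%s\n' "$1" "$(printf '%s' "$rel" | tr '/' ':')"
}

plugin_agent_id my-plugin agents/review/security.md   # my-plugin:review:security
```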

**CLI-defined subagents** are passed as JSON when launching Claude Code. They exist only for that session and aren't saved to disk, making them useful for quick testing or automation scripts. You can define multiple subagents in a single `--agents` call:

> [tab] macOS, Linux, WSL
>
> ```bash theme={null}
> claude --agents '{
>   "code-reviewer": {
>     "description": "Expert code reviewer. Use proactively after code changes.",
>     "prompt": "You are a senior code reviewer. Focus on code quality, security, and best practices.",
>     "tools": ["Read", "Grep", "Glob", "Bash"],
>     "model": "sonnet"
>   },
>   "debugger": {
>     "description": "Debugging specialist for errors and test failures.",
>     "prompt": "You are an expert debugger. Analyze errors, identify root causes, and provide fixes."
>   }
> }'
> ```

> [tab] Windows PowerShell
>
> ```powershell theme={null}
> claude --agents @'
> {
>   "code-reviewer": {
>     "description": "Expert code reviewer. Use proactively after code changes.",
>     "prompt": "You are a senior code reviewer. Focus on code quality, security, and best practices.",
>     "tools": ["Read", "Grep", "Glob", "Bash"],
>     "model": "sonnet"
>   },
>   "debugger": {
>     "description": "Debugging specialist for errors and test failures.",
>     "prompt": "You are an expert debugger. Analyze errors, identify root causes, and provide fixes."
>   }
> }
> '@
> ```

In [non-interactive mode](/docs/en/headless), `--agents` also accepts the path to a JSON file holding the same object, for definitions too large to pass on the command line. For example, `claude -p --agents ./agents.json "Review my changes"` reads the definitions from that file. In an interactive session, Claude Code refuses a file path. The file form requires Claude Code v2.1.281 or later.
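
A script that uses the file form might look like this minimal sketch. The definition reuses the `code-reviewer` example; the function names are hypothetical.

```bash
# Hypothetical helper: write agent definitions to the JSON file at $1.
write_agents_file() {
  cat > "$1" <<'EOF'
{
  "code-reviewer": {
    "description": "Expert code reviewer. Use proactively after code changes.",
    "prompt": "You are a senior code reviewer. Focus on code quality, security, and best practices.",
    "tools": ["Read", "Grep", "Glob", "Bash"],
    "model": "sonnet"
  }
}
EOF
}

# Hypothetical wrapper: -p is needed because interactive sessions refuse a file path.
review_changes() {
  claude -p --agents "$1" "Review my changes"
}
```

Run `write_agents_file ./agents.json && review_changes ./agents.json`.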

Each top-level key in the JSON is an agent's name, and its value is that agent's definition. Don't start a name with `-`. A definition takes these fields:

* **`prompt`**: the agent's system prompt, equivalent to the Markdown body in file-based subagents. `prompt` can be empty, which requires Claude Code v2.1.281 or later. If you use `--agent` to make an agent with an empty `prompt` and no `memory` field the session's agent, the session's system prompt is left unchanged.
* **[Frontmatter fields](#supported-frontmatter-fields)**: `description`, `tools`, `disallowedTools`, `model`, `permissionMode`, `mcpServers`, `hooks`, `maxTurns`, `autoCompactWindow`, `skills`, `initialPrompt`, `memory`, `effort`, `background`, `omitClaudeMd`, and `isolation`.
* **Ignored fields**: `color` and `experimental` have no effect here; Claude Code ignores them rather than rejecting the definition.

For what Claude Code does with a value it can't load, and the flags and environment variable that skip that check, see [`Invalid --agents configuration`](/docs/en/errors#invalid-agents-configuration).

**Managed subagents** are deployed by organization administrators. Place Markdown files in `.claude/agents/` inside the [managed settings directory](/docs/en/managed-settings#delivery-mechanisms), using the same frontmatter format as project and user subagents. Managed definitions take precedence over project and user subagents with the same name.

**Plugin subagents** come from [plugins](/docs/en/plugins/overview) you've installed. They load automatically alongside your custom subagents and appear in the @-mention typeahead under their scoped name. See the [plugin components reference](/docs/en/plugins/components#agents) for details on creating plugin subagents.

> [!NOTE]
>
> For security reasons, plugin subagents don't support the `hooks`, `mcpServers`, or `permissionMode` frontmatter fields. These fields are ignored when loading agents from a plugin. If you need them, copy the agent file into `.claude/agents/` or `~/.claude/agents/`. You can also add rules to [`permissions.allow`](/docs/en/settings-reference#permissions-allow) in `settings.json` or `settings.local.json`, but these rules apply to the entire session, not only the plugin subagent.
>
> If you're the plugin's author, ship the hooks in the plugin's [`hooks/hooks.json`](/docs/en/plugins/components#hooks) and the MCP servers in its [`.mcp.json`](/docs/en/plugins/components#mcp-servers) instead. They apply whenever the plugin is enabled rather than only inside the subagent.

You can also reuse a subagent definition as an [agent team](/docs/en/agent-teams) teammate: name the subagent type when you ask Claude to spawn the teammate, and Claude Code applies parts of that definition to it. For which scopes and which parts apply in each display mode, see [Use subagent definitions for teammates](/docs/en/agent-teams#use-subagent-definitions-for-teammates).

### Write subagent files

Subagent files use YAML frontmatter for configuration, followed by the system prompt in Markdown:

```markdown .claude/agents/code-reviewer.md theme={null}
---
name: code-reviewer
description: Reviews code for quality and best practices
tools: Read, Glob, Grep
model: sonnet
---

You are a code reviewer. When invoked, analyze the code and provide
specific, actionable feedback on quality, security, and best practices.
```

> [!NOTE]
>
> Claude Code watches `~/.claude/agents/` and `.claude/agents/`. When you add or edit a subagent file on disk, or ask Claude to write one for you, Claude Code detects the change within a few seconds and the next delegation uses the updated definition, with no restart needed.
>
> Some cases still need a restart:
>
> * Claude Code doesn't watch `.claude/agents/` inside directories added with `--add-dir` or `/add-dir`, so after adding or editing a subagent there, restart to load the change.
> * Sessions started with `--disable-slash-commands` don't watch these directories at all.

The frontmatter defines the subagent's metadata and configuration. The body becomes the system prompt that guides the subagent's behavior. Subagents receive this system prompt plus basic environment details like the working directory, not the Claude Code system prompt.

In [non-interactive mode](/docs/en/headless), pass [`--append-subagent-system-prompt`](/docs/en/cli-reference#cli-flags) to append your text to the end of every subagent's system prompt, including nested subagents. The exception is a [forked subagent](#fork-the-current-conversation), which reuses the conversation's own prompt. The flag requires Claude Code v2.1.205 or later. If your text is too long to pass on the command line, save it to a file and pass the path with `--append-subagent-system-prompt-file` instead. The file flag requires Claude Code v2.1.261 or later.
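
A wrapper that picks between the two flags could look like this minimal sketch. The flags are the ones described here; the function name and its rule of treating an existing path as a file are assumptions.

```bash
# Hypothetical wrapper: $1 = rules text or a path to a rules file, $2 = task
run_with_subagent_rules() {
  # Assumption of this sketch: an existing file path means "use the file flag".
  if [ -f "$1" ]; then
    claude -p --append-subagent-system-prompt-file "$1" "$2"
  else
    claude -p --append-subagent-system-prompt "$1" "$2"
  fi
}
```

For example, `run_with_subagent_rules "Cite file paths in every finding." "Review my changes"` passes the text inline.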

#### Where subagent commands run

A subagent starts in the main conversation's current directory when that directory is inside the session's [working directories](/docs/en/permissions#working-directories). Within a subagent, `cd` commands don't persist between Bash or PowerShell tool calls and don't affect the main conversation's working directory.

To run a subagent in its own [git worktree](/docs/en/worktrees), set [`isolation: worktree`](#supported-frontmatter-fields). Its Bash and PowerShell commands then fail with an error if their working directory resolves to your main checkout. For the other checks on a subagent in a worktree, and what they miss, see [How Claude Code enforces isolation](/docs/en/worktrees#how-claude-code-enforces-isolation).
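
An isolated subagent definition might look like this minimal sketch. Only `isolation: worktree` comes from this section; the helper, the `refactorer` name, the description, and the prompt are hypothetical.

```bash
# Hypothetical helper: write a worktree-isolated subagent into the directory at $1.
# The name, description, and prompt are illustrative assumptions.
write_isolated_agent() {
  mkdir -p "$1"
  cat > "$1/refactorer.md" <<'EOF'
---
name: refactorer
description: Tries larger refactors away from the main checkout
isolation: worktree
---

Make the requested refactor, run the tests, and summarize what changed.
EOF
}
```

Run `write_isolated_agent .claude/agents` from the project root.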

### Frontmatter reference

Configure a subagent with YAML [frontmatter](/docs/en/glossary#frontmatter) between `---` markers at the top of its file, and write its system prompt as Markdown after the closing `---`. Only `name` and `description` are required.

Multi-word field names use camelCase, such as `maxTurns` and `disallowedTools`, and must match the table exactly: Claude Code ignores a field it doesn't recognize without reporting an error.

* To find a misspelled top-level field in a subagent that loaded, run [`claude --debug`](/docs/en/cli-reference#cli-flags) in your shell and search the debug log at `~/.claude/debug/<session-id>.txt` for `does not recognize or apply`. Requires Claude Code v2.1.296 or later.
* To find out why a subagent file didn't load, see [Subagent files Claude Code skips](#subagent-files-claude-code-skips).
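
The debug log search can be sketched as a one-line helper. The log path and search phrase are the ones given here; the function name and its optional directory argument are hypothetical.

```bash
# Hypothetical helper: show log lines about unrecognized frontmatter fields.
# $1 = session ID, $2 = optional log directory (defaults to ~/.claude/debug)
find_unrecognized_fields() {
  grep -n 'does not recognize or apply' "${2:-$HOME/.claude/debug}/$1.txt"
}
```

Start a session with `claude --debug` first so the log file exists.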

| Field | Required | Description |
| :- | :- | :- |
| `name` | Yes | Unique identifier of at most 256 characters, such as `code-reviewer` or `reviewer-v2`. [Hooks](/docs/en/hooks#subagentstart) receive this value as `agent_type`. The filename doesn't have to match. Names can't contain `:`, which is reserved for [plugin-scoped identifiers](/docs/en/plugins/overview) such as `my-plugin:reviewer` |
| `description` | Yes | When Claude should delegate to this subagent |
| `tools` | No | [Tools](#available-tools) the subagent can use, as a comma-separated string such as `Read, Grep, Bash` or a YAML list. If omitted, the subagent inherits every tool available to subagents. If no entry in the list resolves to a tool, the subagent usually [fails to launch](/docs/en/errors#agent-would-be-spawned-with-zero-tools) with an error naming the entries. To preload skills into context, use the `skills` field rather than listing `Skill` here |
| `disallowedTools` | No | Tools to deny, removed from the inherited or specified list. Same format as `tools`. An entry with a specifier, such as `Bash(git push *)`, still [removes the whole tool](#restrict-which-tools-a-subagent-can-use) |
| `model` | No | [Model](#choose-a-model) to use: `sonnet`, `opus`, `haiku`, `fable`, a full model ID such as `claude-opus-5-5`, or `inherit`. When you omit it, Claude Code picks the model in the [subagent model order](#choose-a-model) |
| `permissionMode` | No | [Permission mode](#permission-modes): `default`, `acceptEdits`, `auto`, `dontAsk`, `bypassPermissions`, `plan`, or `manual` as an alias for `default`. Ignored for [plugin subagents](#choose-the-subagent-scope) |
| `maxTurns` | No | Maximum number of agentic turns before the subagent stops. When the subagent reaches the limit, Claude Code returns its output marked as partial, and Claude can [resume it](#resume-subagents) to continue. The partial marking requires Claude Code v2.1.246 or later |
| `autoCompactWindow` | No | Lower the [auto-compact window](#subagent-auto-compact-window) for this subagent to a token count of `100000` or more. Requires Claude Code v2.1.296 or later |
| `skills` | No | [Skills](/docs/en/skills) to preload into the subagent's context at startup. The full skill content is injected, not only the description. Subagents can still invoke unlisted project, user, and plugin skills through the Skill tool |
| `mcpServers` | No | [MCP servers](/docs/en/mcp) to add to any that this subagent inherits. Each entry is the name of an already-configured server, such as `"slack"`, or an inline definition with the server name as key and a full [MCP server config](/docs/en/mcp#installing-mcp-servers) as value. Ignored for [plugin subagents](#choose-the-subagent-scope) |
| `hooks` | No | [Lifecycle hooks](#define-hooks-for-subagents) scoped to this subagent. Ignored for [plugin subagents](#choose-the-subagent-scope) |
| `memory` | No | [Persistent memory scope](#enable-persistent-memory): `user`, `project`, or `local`. Enables cross-session learning |
| `background` | No | Set to `true` to keep this subagent in the background even when Claude asks to wait for it. By default, custom subagents Claude spawns from the main conversation already [start in the background](#run-subagents-in-foreground-or-background) |
| `omitClaudeMd` | No | Set to `true` to start this subagent without the user, project, and local CLAUDE.md files in its [initial context](#what-loads-at-startup); [managed policy files](/docs/en/memory#how-claude-md-files-load) still load, except for [managed subagents](#choose-the-subagent-scope). Use it for subagents that take everything they need from the delegation prompt. Ignored when the agent runs as the main session agent via `--agent` or the `agent` setting. Requires Claude Code v2.1.271 or later |
| `effort` | No | Effort level when this agent runs as a subagent. Overrides the session effort level, but not the [`CLAUDE_CODE_EFFORT_LEVEL`](/docs/en/env-vars#variables) environment variable. Options: `low`, `medium`, `high`, `xhigh`, `max`; available levels depend on the model. See [Choose an effort level](#choose-an-effort-level) |
| `isolation` | No | Set to `worktree` to run the subagent in a temporary [git worktree](/docs/en/worktrees). By default, the worktree branches from your [default branch](/docs/en/worktrees#choose-the-base-branch) rather than the parent session's `HEAD`. Claude Code [can remove the worktree](/docs/en/worktrees#isolate-subagents-with-worktrees) if the subagent leaves it unchanged |
| `color` | No | Display color for the subagent in the task list and transcript. Accepts `red`, `blue`, `green`, `yellow`, `purple`, `orange`, `pink`, or `cyan` |
| `initialPrompt` | No | Auto-submitted as the first user turn when this agent runs as the main session agent (via `--agent` or the `agent` setting). [Commands](/docs/en/commands) and [skills](/docs/en/skills) are processed. Prepended to any user-provided prompt. Ignored for [plugin subagents](#choose-the-subagent-scope) |
| `experimental` | No | Map of experimental options. Set its `cacheTtl` key to `5m` or `1h` to choose the [prompt cache lifetime](/docs/en/prompt-caching#choose-the-ttl-yourself) for this subagent's requests. The value applies at the frontmatter's place in the [cache lifetime precedence](/docs/en/prompt-caching#choose-the-ttl-yourself). Claude Code ignores any other value, ignores `1h` while your Claude subscription is using usage credits, and reads the field only from subagent files. Requires Claude Code v2.1.248 or later |

Write `cacheTtl` inside the `experimental` map, not at the top level of the frontmatter.

```yaml theme={null}
---
name: repo-auditor
description: Audits a large repository and reports what it finds
experimental:
  cacheTtl: 1h
---
```

#### Subagent files Claude Code skips

Claude Code skips a file in a project, user, or managed `agents` directory, or in one under a directory you add with `--add-dir`, when the frontmatter has any of these problems:

* **No `name`**: Claude Code treats the file as documentation kept beside your agents.
* **An opening `---` that isn't the file's first line**: Claude Code reads the file as having no frontmatter and treats it as documentation.
* **A `name` that starts with `-`, contains `:`, or is longer than 256 characters**: Claude Code skips the file and writes an error to the debug log.
* **A `name` but no `description`**: Claude Code skips the file and writes the reason to the debug log.
* **YAML that doesn't parse**: Claude Code reads no fields from the file, skips it, and writes the parse error to the debug log.

To see the debug log, run Claude Code with `--debug` and open `~/.claude/debug/<session-id>.txt`.
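
The first four conditions can be sketched as a rough lint check. `check_agent_file` and its messages are hypothetical, not Claude Code output. It assumes unquoted, single-line fields and doesn't parse YAML, so it can't catch the last condition.

```bash
# Hypothetical helper: report why a subagent file would likely be skipped.
# Assumption: name and description are unquoted, single-line fields.
check_agent_file() {
  if [ "$(head -n 1 "$1")" != "---" ]; then
    echo "skipped: first line is not ---"
    return 0
  fi

  # Keep only the lines between the opening and closing --- markers.
  frontmatter=$(awk 'NR == 1 { next } /^---$/ { exit } { print }' "$1")
  name=$(printf '%s\n' "$frontmatter" | sed -n 's/^name: *//p')
  description=$(printf '%s\n' "$frontmatter" | sed -n 's/^description: *//p')

  if [ -z "$name" ]; then
    echo "skipped: no name"
    return 0
  fi
  case $name in
    -* | *:*)
      echo "skipped: invalid name"
      return 0
      ;;
  esac
  if [ "${#name}" -gt 256 ]; then
    echo "skipped: invalid name"
  elif [ -z "$description" ]; then
    echo "skipped: no description"
  else
    echo "ok"
  fi
}
```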

A [plugin subagent](/docs/en/plugins/components#agents) whose frontmatter has no `name` or doesn't parse can still load, under its filename.

##### Check an `agents` directory before a session

To find files in an `agents` directory whose frontmatter doesn't parse, run `claude plugin validate` against the directory, for example `.claude/agents` or `~/.claude/agents`. Claude Code checks only [the directory you name](/docs/en/plugins/cli-reference#validate-a-directory), and doesn't flag a file whose frontmatter parses but has no `name`.
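
Because each run checks one directory, covering several takes a loop. This minimal sketch uses a hypothetical wrapper and assumes `claude plugin validate` exits with a nonzero status when it finds a problem.

```bash
# Hypothetical wrapper: validate each agents directory that exists.
# Assumption: the command exits nonzero when validation fails.
validate_agent_dirs() {
  rc=0
  for dir in "$@"; do
    if [ -d "$dir" ]; then
      claude plugin validate "$dir" || rc=1
    fi
  done
  return "$rc"
}
```

Run `validate_agent_dirs .claude/agents ~/.claude/agents` to check the project and user directories together.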

### Choose a model

By default, a subagent you define runs on the same model as the conversation that starts it. To choose its model yourself, set the [`model`](#supported-frontmatter-fields) field in its definition to one of these values:

* **Model alias**: `sonnet`, `opus`, `haiku`, or `fable`
* **Full model ID**: a value the [`--model`](/docs/en/cli-reference#cli-flags) flag accepts, such as `claude-opus-5-5` or `claude-sonnet-5`
* **`inherit`**: the main conversation's model, or the spawning subagent's model for a [nested subagent](#which-model-a-nested-subagent-runs-on)

When more than one source sets a model, Claude Code uses the first in this order:

1. The per-invocation `model` parameter, which Claude can pass when it starts the subagent. On an Agent tool call, the parameter takes a model alias, not a full model ID or `inherit`.
2. The `model` field in the subagent's definition, including `inherit`
3. The [`CLAUDE_CODE_SUBAGENT_MODEL`](/docs/en/model-config#environment-variables) environment variable
4. The main conversation's model, or the spawning subagent's model for a nested subagent

If Claude passed an alias, the subagent keeps that alias when it [resumes or receives a follow-up message](#resume-subagents). If an installed [mod](/docs/en/plugins/mods/overview) sets a model in its [`agent.spawn`](/docs/en/plugins/mods/reference#subagents) hook, Claude Code uses that model in place of the per-invocation parameter.

Setting `CLAUDE_CODE_SUBAGENT_MODEL` by itself doesn't change the model the built-in Explore and Plan subagents run on. To change it, see [Run every subagent on one model](#run-every-subagent-on-one-model).
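
For a subagent you define, the four-step order can be sketched as follows. `resolve_subagent_model` is hypothetical and leaves out mod hooks, forced models, allowlists, and the Explore and Plan exception.

```bash
# Hypothetical sketch of the model order for a custom subagent.
# $1 = per-invocation alias (may be empty)
# $2 = model field from the definition (may be empty)
# $3 = model of the conversation or subagent that spawns it
resolve_subagent_model() {
  if [ -n "$1" ]; then
    echo "$1"
  elif [ "$2" = "inherit" ]; then
    echo "$3"   # inherit counts as a set value, so the env variable is skipped
  elif [ -n "$2" ]; then
    echo "$2"
  elif [ -n "${CLAUDE_CODE_SUBAGENT_MODEL:-}" ]; then
    echo "$CLAUDE_CODE_SUBAGENT_MODEL"
  else
    echo "$3"
  fi
}

resolve_subagent_model haiku sonnet opus   # haiku
resolve_subagent_model "" inherit opus     # opus
```

Omitting `model` and setting `model: inherit` differ only when `CLAUDE_CODE_SUBAGENT_MODEL` is set: the omitted field falls through to the variable, while `inherit` doesn't.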

#### Which model a nested subagent runs on

By default, a [nested subagent](#let-subagents-spawn-their-own-subagents) you define runs on the model of its parent, the subagent that spawned it. To run the nested subagent on another model, set its `model` field to that model.

For example, suppose your main conversation runs on Opus and starts a reviewer subagent on Haiku. By default, these subagents run on Haiku when the reviewer spawns them:

* A subagent with `model: inherit` or no `model` field
* The built-in Explore, Plan, and general-purpose subagents
* A [fork](#fork-the-current-conversation)
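
Inheritance down a chain of subagents can be sketched as follows. `model_down_chain` is hypothetical and assumes no per-invocation model or environment variable applies.

```bash
# Hypothetical sketch: $1 = main conversation's model; each later argument is
# the model field of the next subagent down ("" or inherit keeps the parent's).
# Assumption: no per-invocation model or environment override is set.
model_down_chain() {
  model=$1
  shift
  for field in "$@"; do
    case $field in
      "" | inherit) ;;      # keep the parent's model
      *) model=$field ;;    # an explicit model replaces it
    esac
  done
  echo "$model"
}

model_down_chain opus haiku inherit   # haiku
```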

#### Check a subagent's model

To check which model a subagent is running on, run [`/tasks`](/docs/en/commands). Claude Code names the model on the subagent's row, and adds the [effort level](/docs/en/model-config#adjust-effort-level) set for that subagent, if any. Requires Claude Code v2.1.242 or later.

#### Run every subagent on one model

To apply one model to every subagent, [teammate](/docs/en/agent-teams#specify-teammates-and-models), and [workflow agent](/docs/en/workflows), set `CLAUDE_CODE_SUBAGENT_MODEL` to that model and `CLAUDE_CODE_SUBAGENT_MODEL_FORCE` to `1`. Requires Claude Code v2.1.257 or later.

For example, to run every subagent on Haiku, set both variables in the `env` block of a [settings file](/docs/en/settings):

```json theme={null}
{
  "env": {
    "CLAUDE_CODE_SUBAGENT_MODEL": "haiku",
    "CLAUDE_CODE_SUBAGENT_MODEL_FORCE": "1"
  }
}
```

To check that the setting took effect, run [`/tasks`](/docs/en/commands) while a subagent is running. The subagent's row shows the model it runs on.
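
To try this for a single launch without editing a settings file, you can set both variables in the shell. This minimal sketch uses a hypothetical wrapper and assumes no settings file overrides the values.

```bash
# Hypothetical wrapper: force one model onto every subagent for this launch.
# $1 = model; remaining arguments are passed to claude.
# Assumption: no settings file overrides these two variables.
claude_with_forced_model() {
  model=$1
  shift
  CLAUDE_CODE_SUBAGENT_MODEL="$model" CLAUDE_CODE_SUBAGENT_MODEL_FORCE=1 claude "$@"
}
```

For example, `claude_with_forced_model haiku` starts an interactive session.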

While `CLAUDE_CODE_SUBAGENT_MODEL_FORCE` is [on](/docs/en/env-vars), Claude Code ignores the `model` field in subagent definitions, and Claude can't pass a model when it starts a subagent. The following subagents still run on their parent conversation's model:

* A [fork](#fork-the-current-conversation)
* A [skill that runs in a subagent](/docs/en/skills#run-skills-in-a-subagent) with `model: inherit`

If you set only `CLAUDE_CODE_SUBAGENT_MODEL_FORCE`, subagents run on the main conversation's model, except that the built-in Explore subagent runs on the [model listed for it under Built-in subagents](#built-in-subagents).
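
These rules can be sketched as a small lookup. The function `forced_model`, its `kind` labels, and the `explore-default` placeholder are hypothetical, and the sketch models only the behavior this section describes, not Claude Code's actual implementation:

```bash theme={null}
# Hypothetical helper: prints the model a subagent runs on while
# CLAUDE_CODE_SUBAGENT_MODEL_FORCE is on.
# Arguments: kind, parent's model, main conversation's model,
#            value of CLAUDE_CODE_SUBAGENT_MODEL (empty if unset)
forced_model() {
  kind=$1 parent=$2 main=$3 override=$4

  # Forks and skills with `model: inherit` keep their parent's model
  case $kind in
    fork|inherit-skill) echo "$parent"; return ;;
  esac

  if [ -n "$override" ]; then
    echo "$override"          # both variables set
  elif [ "$kind" = explore ]; then
    echo explore-default      # placeholder for the model listed for Explore
  else
    echo "$main"              # only the FORCE variable set
  fi
}

forced_model custom opus opus haiku   # prints haiku
forced_model fork opus opus haiku     # prints opus
```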

#### Which version a model alias selects

By default, a subagent with a model alias runs on the [version the alias points to](/docs/en/model-config#model-aliases). With a family alias such as `opus` in the `model` field or per-invocation parameter, the subagent runs on its parent conversation's model in two cases:

* **Same family**: for example, if your main conversation runs on `claude-opus-4-7`, a subagent with `model: opus` runs on that version too. To run another version, set a full model ID in the `model` field.
* **Unknown family**: Claude Code can't tell the parent model's family, such as with an Amazon Bedrock ARN it [can't look up](/docs/en/amazon-bedrock#iam-configuration). This case applies only to the `opus` alias on [a provider other than the Anthropic API](/docs/en/third-party-integrations). To choose the Opus version, set [`ANTHROPIC_DEFAULT_OPUS_MODEL`](/docs/en/model-config#environment-variables).
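
As a sketch of pinning a version, this definition uses a full model ID instead of the `opus` alias. The subagent name `pinned-reviewer` is hypothetical, and the example assumes `claude-opus-4-7` is available to your account:

```bash theme={null}
mkdir -p .claude/agents

# Hypothetical subagent; a full model ID doesn't follow the parent's Opus version
cat > .claude/agents/pinned-reviewer.md <<'EOF'
---
name: pinned-reviewer
description: Reviews code on a fixed Opus version
model: claude-opus-4-7
---

Review the changes you're given and list concrete problems.
EOF
```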

#### When an allowlist blocks a subagent model

An [`availableModels`](/docs/en/model-config#restrict-model-selection) allowlist in your settings can block the model set for a subagent. When it does, any subagent other than [`web-fetch`](/docs/en/tools-reference#which-model-the-web-fetch-subagent-runs-on) runs on the first of these models that applies:

1. For a blocked family alias, the newest permitted version in that family, on [providers that support this substitution](/docs/en/model-config#restrict-model-selection)
2. The model in `CLAUDE_CODE_SUBAGENT_MODEL`, if you set it, under these same rules
3. The main conversation's model, or the spawning subagent's model for a nested subagent

For a top-level subagent in an interactive session, a notice names the requested model and its replacement. To run a particular model, change the blocked value to one the allowlist permits.
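
The fallback order can be sketched as follows. The model IDs and both functions are hypothetical, and the sketch assumes the allowlist is ordered newest first, each ID starts with its family name, and the provider supports alias substitution:

```bash theme={null}
# Hypothetical allowlist, ordered newest first (assumption)
ALLOWED="opus-b opus-a haiku-a"

# Prints a permitted model for the requested value, or returns 1 if there is none
permitted() {
  for m in $ALLOWED; do
    if [ "$m" = "$1" ]; then echo "$m"; return 0; fi   # allowed as requested
  done
  for m in $ALLOWED; do
    case $m in "$1"-*) echo "$m"; return 0 ;; esac     # newest in the alias's family
  done
  return 1
}

# Arguments: requested model, CLAUDE_CODE_SUBAGENT_MODEL (may be empty), parent's model
pick_model() {
  if permitted "$1"; then return 0; fi
  if [ -n "$2" ] && permitted "$2"; then return 0; fi
  echo "$3"
}

pick_model opus "" parent-model        # prints opus-b
pick_model sonnet haiku parent-model   # prints haiku-a
pick_model sonnet "" parent-model      # prints parent-model
```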

### Extended thinking in subagents

Subagents inherit your main conversation's [extended thinking](/docs/en/model-config#extended-thinking) configuration. There is no per-subagent thinking setting.

### Choose an effort level

To run a subagent at its own [effort level](/docs/en/model-config#adjust-effort-level), set the [`effort`](#supported-frontmatter-fields) field in its definition.

When you ask Claude to run a non-fork subagent at a specific effort level, Claude can also pass an `effort` parameter for that invocation. The parameter overrides the `effort` field and stays in effect when the subagent is [resumed](#resume-subagents). The [`CLAUDE_CODE_EFFORT_LEVEL`](/docs/en/env-vars#variables) environment variable takes precedence over both. The per-invocation parameter requires Claude Code v2.1.292 or later.
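
A minimal sketch of setting the field in a definition. The name `bug-hunter` is hypothetical, and the example assumes the subagent's model supports the `high` level:

```bash theme={null}
mkdir -p .claude/agents

# Hypothetical subagent; `effort: high` assumes the model supports that level
cat > .claude/agents/bug-hunter.md <<'EOF'
---
name: bug-hunter
description: Investigates bugs that are hard to reproduce
effort: high
---

Trace the bug to its root cause before proposing a fix.
EOF
```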

#### When a subagent has no `effort` field or parameter

A subagent other than a fork, forked skill, or [teammate](#subagent-names) runs at the first of these levels that applies to it:

1. The level in `CLAUDE_CODE_EFFORT_LEVEL`, if you set it
2. The `effort` set for the [subagent that spawned it](#let-subagents-spawn-their-own-subagents), or a level set only for the current turn, such as a [skill's `effort`](/docs/en/skills#frontmatter-reference)
3. The level in [`CLAUDE_CODE_SUBAGENT_EFFORT`](/docs/en/env-vars#variables), if you set it

If none of these applies, a subagent on the main conversation's model runs at the level you pick in the session, such as with `/effort`, or set with `--effort`. For a subagent on another model, [that level doesn't apply](/docs/en/model-config#effort-level-of-subagents-and-teammates); to choose its level, set the `effort` field.
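
Combined with the `effort` field and parameter, the precedence can be sketched as a first-match lookup. The function `resolve_effort` and the `unspecified` placeholder are hypothetical, and the sketch covers only subagents that aren't forks, forked skills, or teammates:

```bash theme={null}
# Hypothetical helper; pass an empty string for anything that isn't set.
# $1 CLAUDE_CODE_EFFORT_LEVEL       $2 per-invocation effort parameter
# $3 effort field                   $4 spawning subagent's or current turn's level
# $5 CLAUDE_CODE_SUBAGENT_EFFORT    $6 session level
# $7 "yes" if the subagent runs on the main conversation's model
resolve_effort() {
  for level in "$1" "$2" "$3" "$4" "$5"; do
    if [ -n "$level" ]; then echo "$level"; return; fi
  done

  # The session level carries over only on the main conversation's model
  if [ "$7" = yes ]; then echo "$6"; else echo unspecified; fi
}

resolve_effort "" low high "" "" medium yes   # prints low
resolve_effort "" "" "" "" "" medium yes      # prints medium
```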

### Control subagent capabilities

You can control what subagents can do through tool access, permission modes, and conditional rules.

#### Available tools

Subagents inherit the [built-in tools](/docs/en/tools-reference) and MCP tools available in the main conversation, narrowed by two filters. The first removes a short list of tools from every subagent. The second reduces the built-in tool set for subagents that run in the [background](#run-subagents-in-foreground-or-background), which is the default.

On macOS, Linux, and WSL, a subagent can also receive the Glob and Grep tools when the main conversation doesn't have them, as described under [Glob tool behavior](/docs/en/tools-reference#glob-tool-behavior). [Forks](#fork-the-current-conversation) skip both filters and receive their parent conversation's exact tool pool.

The first filter removes these tools, even when listed in the `tools` field:

* `Agent`, when the subagent is at the [depth limit](#let-subagents-spawn-their-own-subagents); in a [fork](#fork-the-current-conversation) the tool stays listed but returns an error instead of spawning
* `AskUserQuestion`
* `CodeHost`
* `EndConversation`, which can end only the main conversation; see [EndConversation tool behavior](/docs/en/tools-reference#endconversation-tool-behavior)
* `EnterPlanMode`
* `ExitPlanMode`, unless the subagent's [`permissionMode`](#permission-modes) is `plan`
* `propose_skills`
* `ScheduleWakeup`
* `WaitForMcpServers`
* `Workflow`

The second filter applies to subagents running in the background. `Agent` and `ExitPlanMode` follow the first filter's conditions wherever the subagent runs. A background subagent keeps every MCP tool, and [`SubagentHandback`](/docs/en/tools-reference) if it reports through that tool. It also keeps `Read`, `Grep`, `Glob`, `LSP`, `Bash`, `PowerShell`, `Edit`, `Write`, `NotebookEdit`, `WebFetch`, `WebSearch`, `TodoWrite`, `Skill`, `ToolSearch`, `EnterWorktree`, `ExitWorktree`, `Monitor`, `TaskStop`, `SendMessage`, `Artifact`, `ListPlugins`, `ListSkills`, `SearchPlugins`, `SearchSkills`, and `REPL`.

Don't rely on other built-in tools in a background subagent: Claude Code removes most of them, whether inherited or listed in the `tools` field. The removal reports no error unless it leaves the `tools` list [resolving to nothing](/docs/en/errors#agent-would-be-spawned-with-zero-tools).

Before v2.1.280, background subagents couldn't use `LSP`.

[`ListAgents`](/docs/en/cross-session-messaging) follows these filters like any built-in tool: a foreground subagent inherits it in sessions where cross-session messaging is enabled, and a background subagent doesn't keep it.
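
The two filters can be sketched for a single tool on a non-fork subagent. The function `filter_tool` is hypothetical, and as a simplification it treats every built-in tool not on the background list as removed and assumes the subagent reports through `SubagentHandback`:

```bash theme={null}
# Hypothetical helper: prints keep or drop.
# Arguments: tool, foreground|background, permissionMode, at depth limit (yes|no)
filter_tool() {
  tool=$1 placement=$2 mode=$3 at_limit=$4

  # First filter: applies wherever the subagent runs
  case $tool in
    Agent)
      if [ "$at_limit" = yes ]; then echo drop; else echo keep; fi; return ;;
    ExitPlanMode)
      if [ "$mode" = plan ]; then echo keep; else echo drop; fi; return ;;
    AskUserQuestion|CodeHost|EndConversation|EnterPlanMode|propose_skills|ScheduleWakeup|WaitForMcpServers|Workflow)
      echo drop; return ;;
  esac

  if [ "$placement" = foreground ]; then echo keep; return; fi

  # Second filter: background subagents keep MCP tools and a fixed built-in set
  case $tool in
    mcp__*|SubagentHandback) echo keep ;;
    Read|Grep|Glob|LSP|Bash|PowerShell|Edit|Write|NotebookEdit) echo keep ;;
    WebFetch|WebSearch|TodoWrite|Skill|ToolSearch|EnterWorktree|ExitWorktree) echo keep ;;
    Monitor|TaskStop|SendMessage|Artifact|REPL) echo keep ;;
    ListPlugins|ListSkills|SearchPlugins|SearchSkills) echo keep ;;
    *) echo drop ;;   # simplification: Claude Code removes most, not all, of the rest
  esac
}

filter_tool ListAgents foreground default no   # prints keep
filter_tool ListAgents background default no   # prints drop
```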

Teammates in [agent teams](/docs/en/agent-teams) additionally keep these tools:

* **Task tools**: `TaskCreate`, `TaskGet`, `TaskList`, and `TaskUpdate`
* **Cron tools**: `CronCreate`, `CronDelete`, and `CronList`

To find out whether a subagent or teammate has the task tools, see [Task-tracking tools in subagents and agent teams](/docs/en/tools-reference#task-tracking-tools-in-subagents-and-agent-teams).

> [!NOTE]
>
> In a session where Claude reads web pages through the built-in [`web-fetch` subagent](/docs/en/tools-reference#web-fetch-subagent), the main conversation has no `WebFetch` tool of its own, and neither do [forks](#fork-the-current-conversation) or [teammates](/docs/en/agent-teams). Other subagents that Claude starts with the Agent tool can still call `WebFetch` themselves.

#### Restrict which tools a subagent can use

To restrict a subagent's tools, use the `tools` or `disallowedTools` field. A tool listed in both is removed.

This example sets `tools` to Read, Grep, Glob, and Bash. The subagent can still change files through Bash:

```yaml theme={null}
---
name: safe-researcher
description: Research agent with restricted capabilities
tools: Read, Grep, Glob, Bash
---
```

This example uses `disallowedTools` to remove Write and Edit. The subagent keeps Bash, MCP tools, and the rest of its [available tools](#available-tools):

```yaml theme={null}
---
name: no-writes
description: Inherits the available tools except file writes
disallowedTools: Write, Edit
---
```

The `tools` and `disallowedTools` fields also take entries for a whole MCP server:

| Goal | Field | Example entry |
| :- | :- | :- |
| Give the subagent every tool from one server | `tools` | `mcp__github__*` |
| Withhold one server's tools | `disallowedTools` | `mcp__github` or `mcp__github__*` |
| Withhold every MCP tool from any server | `disallowedTools` | `mcp__*` |

This example removes every tool from the `github` MCP server and keeps the subagent's other tools:

```yaml theme={null}
---
name: local-only
description: Inherits every tool except those from the github MCP server
disallowedTools: mcp__github
---
```

A `disallowedTools` entry with a specifier, such as `Bash(git push *)`, still removes the whole tool from the subagent. To keep Bash and deny specific commands, add a [Bash deny rule](/docs/en/permissions#bash) such as `Bash(git push *)` to `permissions.deny` in your settings. The rule applies to the main conversation and to subagents, and it [matches the command text Claude writes](/docs/en/permissions#bash-rule-limits).
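
A minimal sketch of that deny rule, assuming you want it in the project's `.claude/settings.json` and the file doesn't exist yet. If it does, merge the `permissions` block into it by hand:

```bash theme={null}
mkdir -p .claude

# Assumption: project settings; skip the write so an existing file isn't overwritten
if [ ! -e .claude/settings.json ]; then
  cat > .claude/settings.json <<'EOF'
{
  "permissions": {
    "deny": ["Bash(git push *)"]
  }
}
EOF
fi
```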

##### MCP server names that contain a double underscore

If a subagent gets none of the tools from an MCP server whose name contains `__`, such as `reports__v2`, check the subagent's `mcp__` entries:

* **In `tools`**: write `mcp__` followed by the [server's whole name](/docs/en/permissions#mcp) and `__*`, as in `mcp__reports__v2__*`. Without the trailing `__*`, `mcp__reports__v2` matches none of that server's tools.
* **In `disallowedTools`**: look for `mcp__reports` or `mcp__reports__*`, the entries that withhold a server named `reports`. With either entry, the subagent loses every `reports__v2` tool as well, because those tool names also begin with `mcp__reports__`. To withhold only the `reports` server's tools, list them one by one instead, such as `mcp__reports__run_query`.
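
The overlap comes from shared name prefixes, which this sketch illustrates with shell glob matching as a stand-in for Claude Code's own matcher. The function `entry_matches` and the tool name `mcp__reports__v2__run_query` are hypothetical:

```bash theme={null}
# Hypothetical helper: prints yes if an entry matches a tool name.
# The entry is left unquoted so the shell treats * as a wildcard.
entry_matches() {
  case $2 in
    $1) echo yes ;;
    *)  echo no ;;
  esac
}

# A server-wide entry for `reports` also catches `reports__v2` tools
entry_matches 'mcp__reports__*' mcp__reports__run_query              # prints yes
entry_matches 'mcp__reports__*' mcp__reports__v2__run_query          # prints yes

# An exact tool name leaves the `reports__v2` tool alone
entry_matches mcp__reports__run_query mcp__reports__v2__run_query    # prints no
```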

#### Restrict which subagents can be spawned

When an agent runs as the main thread with `claude --agent`, it can spawn subagents using the Agent tool. To restrict which subagent types it can spawn, use `Agent(agent_type)` syntax in the `tools` field.

This example names `worker` and `researcher` as the subagent types for the `coordinator` agent:

```yaml theme={null}
---
name: coordinator
description: Coordinates work across specialized agents
tools: Agent(worker, researcher), Read, Bash
---
```

To block specific agents while allowing all others, use [`permissions.deny`](#disable-specific-subagents) instead.

To allow spawning any subagent without restrictions, use `Agent` without parentheses:

```yaml theme={null}
tools: Agent, Read, Bash
```

If you omit `Agent` from the `tools` list, the agent can't use the Agent tool to spawn the [built-in subagents](#built-in-subagents) or your custom subagents.

An `Agent(agent_type)` list applies only when the agent runs as the main thread with `claude --agent`. When the agent runs as a subagent, Claude Code ignores the list, and the agent can spawn subagents up to the [depth limit](#let-subagents-spawn-their-own-subagents).

#### Scope MCP servers to a subagent

Use the `mcpServers` field to give a subagent access to [MCP](/docs/en/mcp) servers that aren't available in the main conversation. Inline servers defined here are connected when the subagent starts, subject to the [trust rule for the agent file's folder](#inline-server-trust), and disconnected when the last agent using them finishes. String references share the parent session's connection.

> [!NOTE]
>
> The `mcpServers` field applies in both contexts where an agent file can run:
>
> * As a subagent, spawned through the Agent tool or an @-mention
> * As the main session, launched with [`--agent`](#invoke-subagents-explicitly) or the `agent` setting
>
> When the agent is the main session, inline server definitions connect at startup alongside servers from [`.mcp.json`](/docs/en/mcp#project-scope) and settings files, under the same [trust rule for the agent file's folder](#inline-server-trust). In `/mcp`, a remote (HTTP or SSE) server you've used before can show the [`cached` status](/docs/en/mcp#managing-your-servers) instead.

Each entry in the list is either an inline server definition or a string referencing an MCP server already configured in your session:

```yaml theme={null}
---
name: browser-tester
description: Tests features in a real browser using Playwright
mcpServers:
  # Inline definition: scoped to this subagent only
  - playwright:
      type: stdio
      command: npx
      args: ["-y", "@playwright/mcp@latest"]
  # Reference by name: reuses an already-configured server
  - github
---

Use the Playwright tools to navigate, screenshot, and interact with pages.
```

Inline definitions use the same schema as `.mcp.json` server entries, keyed by the server name, and support the `stdio`, `http`, `sse`, and `ws` types.

To keep an MCP server out of the main conversation entirely and avoid its tool descriptions consuming context there, define it inline here rather than in `.mcp.json`.

The MCP restrictions that apply to the main session also cover servers declared in subagent frontmatter:

* [`--strict-mcp-config`](/docs/en/cli-reference#cli-flags) and [`--bare`](/docs/en/cli-reference#cli-flags)
* [Enterprise managed MCP configuration](/docs/en/managed-mcp)
* [`allowedMcpServers` and `deniedMcpServers` policies](/docs/en/managed-mcp#policy-based-control-with-allowlists-and-denylists)

When one of these blocks a server, Claude Code skips it and shows a warning naming the blocked servers.

Managed-settings restrictions apply to every subagent regardless of how it is defined. `--strict-mcp-config` doesn't filter servers you pass inline via `--agents` or the SDK `agents` option, since those are explicit caller input.

#### Trust required for inline MCP servers

Claude Code loads an [inline MCP server](#scope-mcp-servers-to-a-subagent) from an agent file in your project's `.claude/agents/` directory, or in an `--add-dir` directory's `.claude/agents/`, only after you [trust the folder the agent file came from](/docs/en/permissions#what-runs-before-you-trust-a-folder). Before v2.1.238, Claude Code loaded these servers without checking trust.

* **Trust that doesn't count**: a parent folder's trust, and the automatic trust a `-p` or SDK session gets for [hooks in settings files](/docs/en/permissions#what-runs-before-you-trust-a-folder)
* **Until you trust the folder**: Claude Code skips every inline server in that agent file and writes the exact `projects["<path>"].hasTrustDialogAccepted` key for `~/.claude.json` to the debug log
* **`--add-dir` directories**: a directory outside your trusted workspace's repository needs its own trust entry, since its `.claude/agents/` files don't inherit your workspace's trust
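
To inspect that key for a folder, you can read it with `jq`, as in this sketch. The function `trust_flag` is hypothetical, and it assumes `jq` is installed and that the path you pass matches the one in the debug log exactly:

```bash theme={null}
# Hypothetical helper: prints the folder's trust flag, or false if the key is missing.
# Arguments: path to .claude.json, folder path as shown in the debug log
trust_flag() {
  jq -r --arg path "$2" '.projects[$path].hasTrustDialogAccepted // false' "$1"
}

# Example call, assuming the current directory is the folder in question:
# trust_flag ~/.claude.json "$PWD"
```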

Claude Code loads two kinds of server without checking trust for the folder the agent file came from:

* A name that references a server you already configured
* An inline server in an agent file from `~/.claude/agents/`, in one you pass with `--agents` or the SDK `agents` option, or in one that managed settings supply

#### Permission modes

Set `permissionMode` to choose the permission mode a subagent runs in. Use each mode's config value; for example, Manual mode is `default`. If you leave the field unset, the subagent inherits the main conversation's [permission mode](/docs/en/permission-modes).

The main conversation's permission mode decides whether Claude Code uses the value you set:

* When the main conversation is in `bypassPermissions`, `acceptEdits`, or [auto mode](/docs/en/permission-modes#eliminate-prompts-with-auto-mode), your subagent runs in that same mode and Claude Code ignores the `permissionMode` you set.

  Under auto mode, the classifier evaluates your subagent's tool calls with the main conversation's block and allow rules. When a subagent that Claude started with the Agent tool finishes, the classifier also reviews its work and its final report before the report is delivered. This review doesn't run for [agent team](/docs/en/agent-teams) teammates. See [How auto mode handles subagents](/docs/en/permission-modes#how-auto-mode-evaluates-actions).

  If a subagent asks for permission while the main conversation is in `bypassPermissions`, check whether its tool call is one of the [actions no mode auto-approves](/docs/en/permission-modes#actions-no-mode-auto-approves).
* When the main conversation is in `plan` mode, the subagent stays in plan mode whichever `permissionMode` you set, unless it runs as an [agent team teammate](#subagent-names) under the [agent teams rules](/docs/en/agent-teams#have-teammates-plan-before-implementing). If you set `dontAsk`, the subagent also doesn't prompt you: an action that plan mode would ask you to approve is denied instead.
* When the main conversation is in `default` or `dontAsk` mode, the subagent runs in the permission mode you set. It keeps the main conversation's permission mode instead in cases such as these:
  * You set `bypassPermissions`. The `bypassPermissions` exception requires Claude Code v2.1.267 or later.
  * You set `auto` and [auto mode isn't available](/docs/en/permission-modes#eliminate-prompts-with-auto-mode) to the subagent, such as when a settings file sets [`disableAutoMode`](/docs/en/settings-reference#disableautomode) or the subagent's model doesn't support auto mode.
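
These cases can be sketched as a decision function. The name `effective_mode` is hypothetical, and the sketch covers only the exceptions listed above, ignores agent team teammates, and assumes v2.1.267 or later:

```bash theme={null}
# Hypothetical helper: prints the mode a subagent runs in.
# Arguments: main conversation's mode, permissionMode (empty if unset),
#            whether auto mode is available to the subagent (yes|no)
effective_mode() {
  main=$1 requested=$2 auto_ok=$3

  # An unset field inherits the main conversation's mode
  if [ -z "$requested" ]; then echo "$main"; return; fi

  # These main modes win over the field. In plan mode, dontAsk still
  # turns prompts into denials, which this sketch doesn't show.
  case $main in
    bypassPermissions|acceptEdits|auto|plan) echo "$main"; return ;;
  esac

  # Main mode is default or dontAsk: honor the field, apart from the listed exceptions
  if [ "$requested" = bypassPermissions ]; then
    echo "$main"
  elif [ "$requested" = auto ] && [ "$auto_ok" != yes ]; then
    echo "$main"
  else
    echo "$requested"
  fi
}

effective_mode default acceptEdits yes         # prints acceptEdits
effective_mode default bypassPermissions yes   # prints default
```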

`permissionMode` accepts these values, and `manual` as an alias for `default`:

| Mode | Behavior |
| :- | :- |
| `default` | Manual mode: prompts for permission |
| `acceptEdits` | Auto-accepts file edits and common filesystem commands for paths in the working directory or `additionalDirectories` |
| `auto` | [Auto mode](/docs/en/permission-modes#eliminate-prompts-with-auto-mode): a background classifier reviews commands and protected-directory writes |
| `dontAsk` | Auto-denies calls that would show a permission prompt, though a [mod](/docs/en/plugins/mods/overview) you installed can still approve [some of those calls](/docs/en/permissions#precedence-among-rules-hooks-and-mods). [Most calls you've allowed](/docs/en/permission-modes#allow-only-pre-approved-tools-with-dontask-mode) still run |
| `bypassPermissions` | [Skip permission prompts](/docs/en/permission-modes#skip-all-checks-with-bypasspermissions-mode). A subagent runs in this mode only when the main conversation does |
| `plan` | [Plan mode](/docs/en/permission-modes#analyze-before-you-edit-with-plan-mode) |

#### Preload skills into subagents

Use the `skills` field to inject skill content into a subagent's context at startup. This gives the subagent domain knowledge without requiring it to discover and load skills during execution.

```yaml theme={null}
---
name: api-developer
description: Implement API endpoints following team conventions
skills:
  - api-conventions
  - error-handling-patterns
---

Implement API endpoints. Follow the conventions and patterns from the preloaded skills.
```

The full content of each listed skill is injected into the subagent's context at startup, up to the first 32 distinct names in the list. This field controls which skills are preloaded, not which skills the subagent can access: without it, the subagent can still discover and invoke project, user, and plugin skills through the Skill tool during execution. To prevent a subagent from invoking skills entirely, omit `Skill` from the [`tools`](#available-tools) list or add it to `disallowedTools`.
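
As a sketch, the definition below preloads one skill and removes the `Skill` tool so the subagent can't invoke others. The name `strict-api-developer` is hypothetical, and the example assumes an `api-conventions` skill exists:

```bash theme={null}
mkdir -p .claude/agents

# Hypothetical subagent: `skills` preloads content, `disallowedTools` blocks further skill calls
cat > .claude/agents/strict-api-developer.md <<'EOF'
---
name: strict-api-developer
description: Implements API endpoints using only the preloaded conventions
skills:
  - api-conventions
disallowedTools: Skill
---

Implement API endpoints. Follow the preloaded conventions.
EOF
```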

You can't preload skills that set [`disable-model-invocation: true`](/docs/en/skills#control-who-invokes-a-skill), since preloading draws from the same set of skills Claude can invoke. This includes the bundled `/verify` skill, which Claude can't run on its own.

If a listed skill is missing or disabled, for example by your organization's policy, Claude Code skips it and logs a warning to the debug log.

> [!NOTE]
>
> Preloading skills is the inverse of [running a skill in a subagent](/docs/en/skills#run-skills-in-a-subagent). With `skills` in a subagent, the subagent controls the system prompt and loads skill content. With `context: fork` in a skill, the skill content is injected into the agent you specify. In both cases the subagent starts without your conversation history.

#### Enable persistent memory

The `memory` field gives the subagent a persistent directory that survives across conversations. The subagent uses this directory to build up knowledge over time, such as your preferences, your corrections, and project decisions.

```yaml theme={null}
---
name: code-reviewer
description: Reviews code for quality and best practices
memory: user
---

You are a code reviewer. As you review code, update your agent memory with
the review preferences and corrections you're given.
```

Choose a scope based on how broadly the memory should apply:

| Scope | Location | Use when |
| :- | :- | :- |
| `user` | A folder in `~/.claude/agent-memory/` named after the subagent | The subagent should remember learnings across all projects |
| `project` | `.claude/agent-memory/<name-of-agent>/` | The subagent's knowledge is project-specific and shareable via version control |
| `local` | `.claude/agent-memory-local/<name-of-agent>/` | The subagent's knowledge is project-specific but shouldn't be checked into version control |

Subagent memory is part of [auto memory](/docs/en/memory#auto-memory): if you turn auto memory off, with the `autoMemoryEnabled` setting or `CLAUDE_CODE_DISABLE_AUTO_MEMORY`, the `memory` field has no effect and the subagent launches without the memory instructions or the memory tool access described below.

When memory is enabled:

* The subagent's system prompt includes instructions for reading from and writing to the memory directory.
* The subagent's system prompt also includes the first 200 lines or 25 KB of `MEMORY.md` in the memory directory, whichever limit it reaches first, with instructions to curate `MEMORY.md` if it exceeds that limit.
* Claude Code adds Read, Write, and Edit to the subagent's tools, and they work outside the memory directory too. To remove one, list it in `disallowedTools`.
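
To get a rough idea of whether a `MEMORY.md` file fits within those limits, you can check its size as in this sketch. The function `memory_status` is hypothetical, and treating the size limit as 25,000 bytes is an assumption:

```bash theme={null}
# Hypothetical helper: prints whether a MEMORY.md file would load in full
memory_status() {
  lines=$(( $(wc -l < "$1") ))
  bytes=$(( $(wc -c < "$1") ))

  # Assumption: the size limit means 25,000 bytes
  if [ "$lines" -gt 200 ] || [ "$bytes" -gt 25000 ]; then
    echo "over limit"
  else
    echo "within limit"
  fi
}

# Example call for a project-scoped subagent named code-reviewer:
# memory_status .claude/agent-memory/code-reviewer/MEMORY.md
```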

##### Persistent memory tips

* `project` is the recommended default scope. It makes subagent knowledge shareable via version control.
* [@-mention the subagent](#invoke-subagents-explicitly) and ask it to consult its memory before starting work: `@agent-code-reviewer Review this PR, and check your memory for patterns you've seen before.`
* In the prompt that starts the task, ask the subagent to update its memory: `@agent-code-reviewer Review this PR, then save what you learned to your memory.`
* Include memory instructions directly in the subagent's markdown file so it proactively maintains its own knowledge base:

  ```markdown theme={null}
  Update your agent memory as you learn the team's preferences, project
  constraints, and the reasons behind key decisions. This builds up
  institutional knowledge across conversations. Write concise notes about
  what you learned and why it matters.
  ```

#### Conditional rules with hooks

For more dynamic control over tool usage, use `PreToolUse` hooks to validate operations before they execute. This is useful when you need to allow some operations of a tool while blocking others.

This example creates a subagent whose hook blocks commands that contain common SQL write keywords. The hook lets other writes through, so connect with a read-only database user. The `PreToolUse` hook runs the script specified in `command` before each Bash tool call executes:

```yaml theme={null}
---
name: db-reader
description: Execute read-only database queries
tools: Bash
hooks:
  PreToolUse:
    - matcher: "Bash"
      hooks:
        - type: command
          command: "./scripts/validate-readonly-query.sh"
---
```

Claude Code [passes hook input as JSON](/docs/en/hooks#pretooluse-input) via stdin to hook commands. The validation script reads this JSON, extracts the Bash command, and [exits with code 2](/docs/en/hooks#exit-code-2-behavior-per-event) to block write operations:

```bash theme={null}
#!/bin/bash
# ./scripts/validate-readonly-query.sh

INPUT=$(cat)

# Exit 2 if jq can't read the input.
# A missing command becomes an empty string, so the script doesn't block the call.
COMMAND=$(echo "$INPUT" | jq -er '.tool_input.command // ""') || { echo "Blocked: can't read hook input" >&2; exit 2; }

# Block SQL write operations (case-insensitive)
if echo "$COMMAND" | grep -iE '\b(INSERT|UPDATE|DELETE|DROP|CREATE|ALTER|TRUNCATE)\b' > /dev/null; then
  echo "Blocked: Only SELECT queries are allowed" >&2
  exit 2
fi

exit 0
```

On macOS and Linux, make the script executable, or the hook fails instead of blocking anything:

```bash theme={null}
chmod +x ./scripts/validate-readonly-query.sh
```

To test the rule, ask the subagent to run an `UPDATE` statement: the script exits with code 2, Claude Code blocks the command, and the subagent sees the `Blocked: Only SELECT queries are allowed` message.
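
You can also exercise the script outside Claude Code by piping it JSON yourself. In this sketch, `try_hook` and the `psql` commands are hypothetical, the payload includes only the `tool_input.command` field the script reads, and the command is assumed to contain no double quotes or backslashes:

```bash theme={null}
# Hypothetical helper: sends a minimal hook payload to a script and prints its exit code.
# Assumption: the command needs no JSON escaping.
try_hook() {
  rc=0
  printf '{"tool_input":{"command":"%s"}}' "$2" | "$1" || rc=$?
  echo "exit code: $rc"
}

# Example calls against the validation script:
# try_hook ./scripts/validate-readonly-query.sh "psql -c 'SELECT * FROM users'"
# try_hook ./scripts/validate-readonly-query.sh "psql -c 'UPDATE users SET active = false'"
```

With `jq` installed, the `SELECT` call should exit with code 0 and the `UPDATE` call with code 2.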

See [Hook input](/docs/en/hooks#pretooluse-input) for the complete input schema and [exit codes](/docs/en/hooks#exit-code-output) for how exit codes affect behavior. On Windows, write hook scripts in PowerShell and add `shell: powershell` to the hook entry as shown in [running hooks in PowerShell](/docs/en/hooks#windows-powershell-tool).

#### Disable specific subagents

To stop Claude from starting specific subagents with the [Agent tool](/docs/en/tools-reference#agent-tool-behavior), add a rule for each to the `deny` array in your [settings](/docs/en/settings-reference#permission-settings). Use the format `Agent(subagent-name)`, where `subagent-name` matches the subagent's `name` field.

```json theme={null}
{
  "permissions": {
    "deny": ["Agent(Explore)", "Agent(my-custom-agent)"]
  }
}
```

This works for both built-in and custom subagents. You can also use the `--disallowedTools` CLI flag:

```bash theme={null}
claude --disallowedTools "Agent(Explore)"
```

See [Permissions documentation](/docs/en/permissions#tool-specific-permission-rules) for more details on permission rules.

### Define hooks for subagents

Subagents can define [hooks](/docs/en/hooks) that run during the subagent's lifecycle. There are two ways to configure hooks:

* **In the subagent's frontmatter**: define hooks that run only while that subagent is active
* **In `settings.json`**: define session-wide hooks that also fire inside subagents. Tool events such as `PreToolUse` and `PostToolUse` fire for the subagent's tool calls the same way they do in the main conversation

Hooks on tool events from [settings files, managed policy settings, and plugins](/docs/en/hooks#hook-locations) all apply inside subagents.

#### Hooks in subagent frontmatter

Define hooks directly in the subagent's markdown file.

> [!NOTE]
>
> Frontmatter hooks fire when the agent is spawned as a subagent through the Agent tool or an @-mention, and when the agent runs as the main session via [`--agent`](#invoke-subagents-explicitly) or the `agent` setting. In the main-session case they run alongside any hooks defined in [`settings.json`](/docs/en/hooks).

To let a project-level subagent's frontmatter hooks run, accept the [workspace trust dialog](/docs/en/permissions#project-allow-rules-and-workspace-trust) for the folder that contains the agent file. Hooks from user-level subagents in `~/.claude/agents/` and from definitions you pass with `--agents` run without this step. If you added a folder with `--add-dir` from outside your trusted workspace's repository, trust that folder separately: its `.claude/agents/` hooks don't inherit the workspace's grant.

Until you trust the folder, the subagent still runs, but Claude Code skips its frontmatter hooks and logs an error to the debug log explaining how to trust the folder. This is a stricter rule than the one for hooks in settings files: trusting a parent folder isn't enough, and a `-p` session doesn't count as trusted. [What runs before you trust a folder](/docs/en/permissions#what-runs-before-you-trust-a-folder) compares the two.

The most common hook events for subagents are:

| Event | Matcher input | When it fires |
| :- | :- | :- |
| `PreToolUse` | Tool name | Before the subagent uses a tool |
| `PostToolUse` | Tool name | After the subagent uses a tool |
| `Stop` | (none) | When the subagent finishes (converted to `SubagentStop` at runtime) |

This example validates Bash commands with the `PreToolUse` hook and runs a linter after file edits with `PostToolUse`:

```yaml theme={null}
---
name: code-reviewer
description: Review code changes with automatic linting
hooks:
  PreToolUse:
    - matcher: "Bash"
      hooks:
        - type: command
          command: "./scripts/validate-command.sh"
  PostToolUse:
    - matcher: "Edit|Write"
      hooks:
        - type: command
          command: "./scripts/run-linter.sh"
---
```
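
One possible `run-linter.sh` is sketched below. It assumes `jq` and ShellCheck are installed, that the hook input carries the edited path in `tool_input.file_path`, and that you only want to lint shell scripts; swap in your project's linter as needed:

```bash theme={null}
mkdir -p scripts

cat > scripts/run-linter.sh <<'EOF'
#!/bin/bash
# Assumption: the edited path arrives on stdin as tool_input.file_path
FILE=$(jq -r '.tool_input.file_path // ""')

# Assumption: ShellCheck is the linter. Send findings to stderr and exit 2 on problems.
case "$FILE" in
  *.sh) shellcheck "$FILE" >&2 || exit 2 ;;
esac

exit 0
EOF

# The hook can't run the script unless it's executable
chmod +x scripts/run-linter.sh
```

The edit has already happened by the time `PostToolUse` fires, so the exit code reports problems rather than preventing the change.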

#### Project-level hooks for subagent events

Configure hooks in `settings.json` that respond to subagent lifecycle events in the main session.

| Event | Matcher input | When it fires |
| :- | :- | :- |
| `SubagentStart` | Agent type name | When a subagent begins execution |
| `SubagentStop` | Agent type name | When a subagent completes |

Both events support matchers to target specific agent types by name. The matcher value is the agent's frontmatter `name` for project-level and user-level subagents, or the plugin-scoped identifier such as `my-plugin:db-agent` for [plugin subagents](/docs/en/plugins/components#agents). A scoped name contains a colon, so it is evaluated as an [unanchored regular expression](/docs/en/hooks#matcher-patterns); anchor it with `^` and `$`, as in `^my-plugin:db-agent$`, to match only that agent.
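
This sketch shows why anchoring matters, using `grep -E` as a stand-in for the matcher's regular expression engine. The function `matching_agents` and the second agent, `my-plugin:db-agent-v2`, are hypothetical:

```bash theme={null}
# Two scoped names that share a prefix; the second is hypothetical
AGENTS='my-plugin:db-agent
my-plugin:db-agent-v2'

# Hypothetical helper: prints the names a matcher pattern would select
matching_agents() {
  printf '%s\n' "$AGENTS" | grep -E "$1" || true
}

matching_agents 'my-plugin:db-agent'     # prints both names
matching_agents '^my-plugin:db-agent$'   # prints only my-plugin:db-agent
```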

This example runs a setup script only when the `db-agent` subagent starts, and a cleanup script when subagents stop:

```json theme={null}
{
  "hooks": {
    "SubagentStart": [
      {
        "matcher": "db-agent",
        "hooks": [
          { "type": "command", "command": "./scripts/setup-db-connection.sh" }
        ]
      }
    ],
    "SubagentStop": [
      {
        "hooks": [
          { "type": "command", "command": "./scripts/cleanup-db-connection.sh" }
        ]
      }
    ]
  }
}
```

See [Hooks](/docs/en/hooks) for the complete hook configuration format, and [the `web-fetch` subagent](/docs/en/tools-reference#web-fetch-subagent) for an exception.

## Work with subagents

### Understand automatic delegation

Claude automatically delegates tasks based on the task description in your request, the `description` field in subagent configurations, and the current context. To encourage proactive delegation, include phrases like "use proactively" in your subagent's `description` field.
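
A minimal sketch of such a description, assuming a `test-runner` subagent whose wording, tools, and prompt are hypothetical. It states what the subagent does and when to use it, and leaves the details to the system prompt:

```bash theme={null}
mkdir -p .claude/agents

# Hypothetical definition; the description is what Claude reads when deciding to delegate
cat > .claude/agents/test-runner.md <<'EOF'
---
name: test-runner
description: Runs the test suite and fixes failures. Use proactively after code changes.
tools: Read, Grep, Glob, Bash, Edit
---

Run the tests, diagnose each failure, and make the smallest fix that passes.
EOF
```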

Keep descriptions brief: Claude Code shows a startup warning when your subagents' combined descriptions pass [the 15,000-token limit](/docs/en/errors#agent-descriptions-are-over-the-15000-token-limit), and still loads every subagent.

If the subagent ships in a [plugin](/docs/en/plugins/overview), you can measure how reliably Claude delegates to it across realistic prompts instead of checking one at a time: [`claude plugin eval`](/docs/en/plugin-evals) runs each prompt with and without the plugin and scores the results.

### Invoke subagents explicitly

When automatic delegation isn't enough, you can request a subagent yourself. Three patterns escalate from a one-off suggestion to a session-wide default:

* **Natural language**: name the subagent in your prompt; Claude decides whether to delegate
* **@-mention**: tells Claude to run the subagent for one task
* **Session-wide**: the whole session runs as that subagent via the `--agent` flag or the `agent` setting

For natural language, there's no special syntax. Name the subagent and Claude typically delegates:

```text wrap theme={null}
Use the test-runner subagent to fix failing tests
Have the code-reviewer subagent look at my recent changes
```

**@-mention the subagent.** Type `@` and pick the subagent from the typeahead, the same way you @-mention files:

```text wrap theme={null}
@"code-reviewer (agent)" look at the auth changes
```

Your full message still goes to Claude, which writes the subagent's task prompt based on what you asked.

Subagents from an enabled [plugin](/docs/en/plugins/overview) appear in the typeahead under their scoped name, such as `my-plugin:code-reviewer` or `my-plugin:review:security` when the plugin [organizes agents into subfolders](#choose-the-subagent-scope).

You can also type the mention manually without using the picker: `@agent-<name>` for local subagents, or `@agent-` followed by the scoped name for plugin subagents, for example `@agent-my-plugin:code-reviewer`. While you type this form the typeahead shows file matches rather than agents. The agent mention still resolves when you submit.

> [!NOTE]
>
> In a local Desktop session, if you type `@` and select a user-level subagent before your first message, the [whole session runs](/docs/en/desktop#cli-flag-equivalents) with that subagent's system prompt and tool restrictions.

**Run the whole session as a subagent.** Pass [`--agent <name>`](/docs/en/cli-reference) to start a session where the main thread itself takes on that subagent's tool restrictions and model:

```bash theme={null}
claude --agent code-reviewer
```

Unless the agent's [prompt is empty](#choose-the-subagent-scope), a custom subagent's system prompt replaces the default Claude Code system prompt entirely, the same way [`--system-prompt`](/docs/en/cli-reference) does. `CLAUDE.md` files and project memory still load through the normal message flow, even when the agent's definition sets [`omitClaudeMd`](#supported-frontmatter-fields). If you use `-p` to run the session as a custom agent that has its own prompt, the session also starts without the [git status snapshot](/docs/en/settings-reference#includegitinstructions).

The agent name appears as `@<name>` in the startup header so you can confirm it's active.

You can also pass a built-in subagent, such as `Explore`.

For a plugin-provided subagent, you can pass the agent name without the plugin prefix, and Claude Code finds it:

```bash theme={null}
claude --agent security-reviewer
```

If multiple plugins provide agents with the same name, pass the scoped name to disambiguate:

```bash theme={null}
claude --agent my-plugin:security-reviewer
```

If the plugin places the agent in a subfolder of its `agents/` directory, include the subfolder in the scoped name, for example `claude --agent my-plugin:review:security`.
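
The naming pattern can be sketched as a small path conversion. The `scoped_agent_name` helper is hypothetical, and it assumes the agent's name matches its file name:

```bash theme={null}
# Hypothetical helper: build a scoped name from a plugin name and an agent file path.
# Usage: scoped_agent_name <plugin> <path-relative-to-plugin-root>
scoped_agent_name() {
  rel=${2#agents/}   # Drop the leading agents/ directory.
  rel=${rel%.md}     # Assumption: the agent's name equals its file name.
  # Each subfolder separator becomes a colon.
  printf '%s:%s\n' "$1" "$(printf '%s' "$rel" | tr '/' ':')"
}

scoped_agent_name my-plugin agents/review/security.md   # prints my-plugin:review:security
```

The same scoped name works after `--agent` and after `@agent-` in a typed mention.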

To make a subagent the default for sessions in a project, set `agent` in `.claude/settings.json`:

```json theme={null}
{
  "agent": "code-reviewer"
}
```

The CLI flag overrides the setting if both are present.

### Run subagents in foreground or background

Subagents can run in the foreground or the background:

* **Foreground subagents** block the main conversation until complete. Permission prompts are passed through to you as they come up.
* **Background subagents** run concurrently while you continue working. When a background subagent reaches a tool call that needs permission, Claude Code surfaces the prompt in your main session and names the subagent that is asking. Approve to let the subagent continue, or press Esc to deny that one tool call without stopping the subagent.

#### Which subagents run in the background

With nothing configured, a subagent other than [`web-fetch`](/docs/en/tools-reference#web-fetch-subagent) that Claude spawns from your main conversation starts in the background.

* **`claude -p` and the Agent SDK**: Claude can wait, on its own judgment or when you ask.
* **Interactive terminal session, VS Code, and desktop app sessions on your machine**: to let Claude wait for a subagent, [turn off fork mode](#let-claude-wait-for-a-subagent), which is [on by default](#turn-fork-mode-on-or-off).

For a skill with `context: fork`, Claude Code follows the rules in [Run skills in a subagent](/docs/en/skills#run-skills-in-a-subagent) instead, whether or not fork mode is on.

#### Let Claude wait for a subagent

1. Turn [fork mode](#turn-fork-mode-on-or-off) off by setting `CLAUDE_CODE_FORK_SUBAGENT` to `0`, for example in [`settings.json`](/docs/en/settings):

   ```json theme={null}
   {
     "env": {
       "CLAUDE_CODE_FORK_SUBAGENT": "0"
     }
   }
   ```

2. Run `claude` again from your shell, or open a new VS Code conversation.

3. Ask Claude to wait when you need a result first, for example "run the reviewer subagent and wait for its report".

To keep working while Claude waits, press **Ctrl+B** in the terminal or click [**Run in background**](/docs/en/vs-code-guide#move-a-running-command-or-subagent-to-the-background) in VS Code.

If you set the [`CLAUDE_CODE_DISABLE_BACKGROUND_TASKS`](/docs/en/env-vars) environment variable to `1` instead of turning fork mode off, Claude waits for subagents to finish before it continues. Background commands are off too, and **Ctrl+B** doesn't move anything to the background.
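
These rules can be summarized as a short decision function. This is a sketch of the documented behavior, not Claude Code's implementation. The function name and its labels are hypothetical, it ignores `web-fetch` and skills with `context: fork`, and it assumes `CLAUDE_CODE_DISABLE_BACKGROUND_TASKS` applies to every session type:

```bash theme={null}
# Hypothetical model of whether Claude waits for a subagent.
# Usage: subagent_wait_mode <headless|interactive>
#   headless:    claude -p or the Agent SDK
#   interactive: terminal, VS Code, or a local desktop session
subagent_wait_mode() {
  if [ "${CLAUDE_CODE_DISABLE_BACKGROUND_TASKS:-}" = 1 ]; then
    echo always-waits   # Assumption: applies regardless of session type.
  elif [ "$1" = headless ]; then
    echo can-wait       # On Claude's judgment or when you ask.
  elif [ "${CLAUDE_CODE_FORK_SUBAGENT:-}" = 0 ]; then
    echo can-wait       # Fork mode is off.
  else
    echo background     # Fork mode is on by default.
  fi
}
```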

#### Tools, permissions, and results of background subagents

Background subagents run with a [smaller built-in tool set](#available-tools) than foreground subagents, except for conversation forks and [resumed](#resume-subagents) foreground subagents.

Background subagents surface every permission prompt in your main session. If your answer extends beyond that one tool call, such as a grant for the rest of the session, Claude Code applies it to the whole session, including your main conversation.

A background subagent can leave a background [Bash or PowerShell command](/docs/en/tools-reference#background-commands) [running past the end of its turn](/docs/en/interactive-mode#how-backgrounding-works). When that command ends, Claude Code sends the subagent a notification.

A background subagent's results reach Claude as a completion notification in a later turn. Claude waits for that notification before reporting the subagent's results, and if you ask about progress first, it reports that the subagent is still running.

#### Finished subagents in the panel and task list

Claude Code clears a background subagent's row from the subagent panel below the prompt input in one of two ways, depending on how the subagent ended:

* When a subagent finishes successfully, Claude Code removes its row immediately. Except in [screen reader mode](/docs/en/accessibility), it shows `/tasks to see subagents` in the footer for 30 seconds. During those 30 seconds, run [`/tasks`](/docs/en/commands) and press `Enter` on the subagent to open its transcript.
* When a subagent fails or you stop it, Claude Code keeps its row for 30 seconds. To clear the row sooner, select it and press `x`.

A background subagent that completes stays listed in [`/tasks`](/docs/en/commands), marked done and sorted below running work, for 30 seconds, or longer if you messaged it. Its detail view stays open when the subagent finishes. Subagents that fail or that you stop leave the list.

You can reopen the transcripts of some subagents that have left the list. Run `/tasks` in the terminal. If a detail view opens, press the key it labels `go back`. Then open the **Earlier in this session** row and press `Enter` on a subagent. Requires Claude Code v2.1.319 or later.

### Subagent names

If you start a session with [agent teams](/docs/en/agent-teams#enable-agent-teams) enabled, Claude can give a subagent a name by passing a `name` parameter on the Agent tool call. It may do so on its own, without asking you first. The name makes the subagent addressable: Claude can [message or resume it by name](#resume-subagents) after it finishes.

In an interactive session with [agent teams](/docs/en/agent-teams) enabled, a subagent that Claude spawns from the main conversation with a `name` launches as a teammate instead, unless the call is a [fork](#fork-the-current-conversation) or passes `isolation` on the call itself. An `isolation` value in the subagent's frontmatter doesn't stop the subagent from launching as a teammate, and the teammate then runs in the main session's working directory. See [How Claude starts agent teams](/docs/en/agent-teams#how-claude-starts-agent-teams).

### API errors in subagents

A subagent whose run ends on an API error, such as a usage limit or a repeated server error, reports that failure back to Claude. What Claude receives depends on where the subagent ran:

* **Foreground**: if a rate limit, overload, or server error cuts off a subagent that already produced text output, the Agent tool returns that partial output with a note that the subagent was cut off and didn't finish its task. A subagent that produced nothing, or whose only output was tool calls, fails with [`Agent terminated early due to an API error`](/docs/en/errors#agent-terminated-early-due-to-an-api-error), followed by the error detail.
* **Background**: the subagent is marked failed, and when it ends, Claude receives a message that names the API error and includes the subagent's last output.

When you configure a [fallback model chain](/docs/en/model-config#fallback-model-chains) and a subagent encounters a failure the chain covers, such as its model being unavailable, Claude Code switches the subagent to the first model in the chain that accepts the request. The subagent keeps working instead of ending on the error.

If a subagent's report opens with the following line, the subagent finished on a fallback model:

```text theme={null}
⚠ This agent switched to <model> because its earlier model could not be used.
```

Once the underlying API error clears, ask Claude to retry the task or [resume the subagent](#resume-subagents).

### Subagent output scanning

Claude Code scans each subagent's final report before Claude reads it. A subagent may have read files, web pages, or command output you never reviewed, and text from those sources can carry instructions aimed at the main conversation. The scan never removes or rewords anything; it makes two kinds of change you may notice in a report:

* **Backslash insertion**: the scan inserts a backslash into text that imitates Claude Code's own output, such as a `<system-reminder>` tag or a line starting with `Human:` or `Assistant:`, so the imitation reads as ordinary text instead of being mistaken for part of the conversation.
* **Marker line**: the scan prepends a line starting with `[harness: subagent output matched instruction-shaped pattern(s):` when the report imitates a tag like `<system-reminder>` or mentions permission settings such as `bypassPermissions` or `--dangerously-skip-permissions`. Permission-setting mentions get the marker line, but the text itself stays as written.

The scan doesn't judge whether content is malicious, and it doesn't change what an instruction in a report can do: a tool call the report leads Claude to make still goes through the session's [permission checks](/docs/en/permissions) and [sandboxing](/docs/en/sandboxing). It isn't a substitute for [restricting what a subagent can reach](#control-subagent-capabilities).
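
If you save a report's text to a file, you can check whether it carries the marker line. This is a minimal sketch with a hypothetical function name, and it assumes the marker still starts its own line in the saved text:

```bash theme={null}
# Hypothetical helper: succeed if a saved report contains the scan's marker line.
# Usage: has_scan_marker <report-file>
has_scan_marker() {
  # In a basic regular expression the parentheses are literal; only [ needs escaping.
  # Assumption: the marker begins a line in the saved file.
  grep -q '^\[harness: subagent output matched instruction-shaped pattern(s):' "$1"
}
```

A match means only that the report contained instruction-shaped text, so read the report before drawing conclusions about its source.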

A report that returns to Claude as the subagent's result also arrives under a header marking it as subagent output. The header states that instructions or approval claims inside the report are the subagent's words and carry no authority from you.

A [background subagent's report](#run-subagents-in-foreground-or-background) arrives inside a completion notification, which is marked as an automated event rather than a message from you.

### Common patterns

#### Isolate high-volume operations

One of the most effective uses for subagents is isolating operations that produce large amounts of output. Running tests, fetching documentation, or processing log files can consume significant context. When you delegate these to a subagent, the verbose output stays in the subagent's context and only the relevant summary returns to your main conversation.

```text wrap theme={null}
Use a subagent to run the test suite and report only the failing tests with their error messages
```

#### Run parallel research

For independent investigations, spawn multiple subagents to work simultaneously:

```text wrap theme={null}
Research the authentication, database, and API modules in parallel using separate subagents
```

Each subagent explores its area independently, then Claude synthesizes the findings.

> [!WARNING]
>
> When subagents complete, their results return to your main conversation. Running many subagents that each return detailed results can consume significant context, and each subagent spends tokens of its own while it runs.

For work that needs to keep running in parallel or won't fit in one context window, run it in [separate sessions](/docs/en/agents) and let Claude [pass findings between them](/docs/en/cross-session-messaging).

#### Chain subagents

For multi-step workflows, ask Claude to use subagents in sequence. Each subagent completes its task and returns results to Claude, which then passes relevant context to the next subagent.

```text wrap theme={null}
Use the code-reviewer subagent to find performance issues, then use the optimizer subagent to fix them
```

### Choose between subagents and main conversation

Use the **main conversation** when:

* The task needs frequent back-and-forth or iterative refinement
* Multiple phases share significant context, such as planning, implementation, and testing
* You're making a quick, targeted change
* Latency matters. A subagent that isn't a [fork](#fork-the-current-conversation) starts fresh and may need time to gather context

Use **subagents** when:

* The task produces verbose output you don't need in your main context
* You want to limit which tools are available for the task
* The work is self-contained and can return a summary

Consider [skills](/docs/en/skills) instead when you want reusable prompts or workflows that run in the main conversation's context rather than in an isolated subagent context.

For a question about something already in your conversation, use [`/btw`](/docs/en/interactive-mode#side-questions-with-%2Fbtw) instead of a subagent. It has no tool access, and the answer isn't added to history.

### Let subagents spawn their own subagents

By default, a subagent can spawn subagents of its own, up to three layers below the main conversation. At the depth limit, Claude Code withholds the `Agent` tool from every subagent except a [fork](#fork-the-current-conversation), so a subagent at the limit does its delegated work itself and returns one summary. A fork at the limit keeps `Agent` in its inherited tool list, but the tool returns an error instead of spawning.

Nested subagents suit a delegated task that itself splits into parallel subtasks, such as a reviewer subagent that dispatches a verifier per finding. By default, the spawning subagent waits for each nested subagent's report. The details depend on the session type:

* **Interactive terminal session**: only the top-level subagent's summary returns to you, because a subagent that launches background subagents waits for their results before it finishes.
* **`claude -p` and the Agent SDK**: the spawning subagent waits only for a foreground nested subagent. A [background](#run-subagents-in-foreground-or-background) nested subagent reports to your main conversation if it outlasts the spawning subagent.

To change the limit, set [`CLAUDE_CODE_MAX_SUBAGENT_SPAWN_DEPTH`](/docs/en/env-vars) to the number of subagent layers you want below your main conversation. For example, this entry in [`settings.json`](/docs/en/settings) caps nesting at two layers:

```json theme={null}
{
  "env": {
    "CLAUDE_CODE_MAX_SUBAGENT_SPAWN_DEPTH": "2"
  }
}
```

With this value, your subagents can delegate to a second layer of their own, and that second layer can't use the `Agent` tool to delegate further. To stop your subagents from delegating with the tool at all, set the variable to `1`.
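
The depth rule can be sketched as a comparison against the limit, counting the main conversation as depth 0. The function and its labels are hypothetical, and the sketch assumes the subagent's definition otherwise allows the `Agent` tool:

```bash theme={null}
# Hypothetical model of the Agent tool's state for a subagent at a given depth.
# Usage: agent_tool_state <depth> <fork|other>
# Depth 1 is a subagent spawned by the main conversation.
agent_tool_state() {
  limit=${CLAUDE_CODE_MAX_SUBAGENT_SPAWN_DEPTH:-3}   # Three layers by default.
  if [ "$1" -lt "$limit" ]; then
    echo available   # Below the limit: the subagent can delegate.
  elif [ "$2" = fork ]; then
    echo errors      # A fork keeps the tool, but it returns an error.
  else
    echo withheld    # Any other subagent doesn't get the tool.
  fi
}
```

With the variable set to `2`, `agent_tool_state 1 other` prints `available` and `agent_tool_state 2 other` prints `withheld`.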

Define a nested subagent in the same [scopes](#choose-the-subagent-scope) as a top-level one. By default, a nested subagent you define runs on the [spawning subagent's model](#which-model-a-nested-subagent-runs-on). To keep a subagent such as a read-only reviewer from spawning other subagents with the Agent tool, omit `Agent` from its [`tools`](#available-tools) list or add it to `disallowedTools`.
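
As a minimal sketch, this definition gives a reviewer read-only tools and leaves `Agent` out of the list. The `readonly-reviewer` name, the helper function, and the choice of tools are illustrative assumptions:

```bash theme={null}
# Hypothetical helper: write a reviewer that can't spawn subagents with the Agent tool.
# Usage: write_readonly_reviewer <agents-dir>
write_readonly_reviewer() {
  mkdir -p "$1"
  # The tools list omits Agent, so this subagent does the review itself.
  cat > "$1/readonly-reviewer.md" <<'EOF'
---
name: readonly-reviewer
description: Reviews code for bugs without editing files
tools: Read, Grep, Glob
---

Review the files you are pointed at and report findings by severity.
EOF
}
```

If you'd rather not list tools, replace the `tools` line with `disallowedTools: Agent` to remove only that tool.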

In the terminal, Claude Code shows nested subagents as a tree in the subagent panel below the prompt input. A row that still has descendants in the panel shows their count as `(+N)`. Open a row to see that subagent's siblings and direct children with a path back to `main`.

### Concurrent subagent limit

Claude Code limits how many subagents Claude can run at once in a session. From v2.1.349, the default on your machine depends on its memory:

* **More than 4 GB**: 64 subagents
* **4 GB or less**: 32 subagents

If you see `Concurrent subagent limit reached`, Claude can start more subagents after running ones finish. To change the limit, set [`CLAUDE_CODE_MAX_CONCURRENT_SUBAGENTS`](/docs/en/env-vars) to a positive whole number.

Some runs work differently:

* **[`/subtask`](#fork-the-current-conversation) forks and [resumed subagents](#resume-subagents)**: count toward the limit but aren't blocked by it
* **[Ultracode](/docs/en/model-config#adjust-effort-level) sessions**: exempt from the limit
* **[Workflow](/docs/en/workflows) agents and [agent team](/docs/en/agent-teams) teammates**: don't count toward the limit
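
The limit and its exceptions can be sketched as two checks. Both function names and the run labels are hypothetical:

```bash theme={null}
# Hypothetical model of the limit. Usage: concurrent_limit <memory-in-GB, rounded up>
concurrent_limit() {
  if [[ "${CLAUDE_CODE_MAX_CONCURRENT_SUBAGENTS:-}" =~ ^[1-9][0-9]*$ ]]; then
    echo "$CLAUDE_CODE_MAX_CONCURRENT_SUBAGENTS"   # A positive whole number in plain digits; anything else is ignored.
  elif [ "$1" -gt 4 ]; then                        # More than 4 GB.
    echo 64
  else
    echo 32
  fi
}

# Hypothetical model of admission. Usage: can_start <kind> <running> <limit>
# <running> includes /subtask forks and resumed subagents,
# and excludes workflow agents and teammates.
can_start() {
  case "$1" in
    subtask|resumed|ultracode|workflow|teammate) return 0 ;;   # Never blocked.
    *) [ "$2" -lt "$3" ] ;;                                    # Needs a free slot.
  esac
}
```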

### Manage subagent context

#### What loads at startup

A subagent other than a [fork](#fork-the-current-conversation) starts with a fresh, isolated context window. It doesn't see your full conversation history, the skills you've already invoked, or the files Claude has already read. Claude composes a delegation message that summarizes the task, and the subagent works from there.

A non-fork subagent's initial context includes:

* **System prompt**: the agent's own prompt plus environment details that Claude Code appends. Custom subagents define theirs in the [markdown body](#write-subagent-files) or `prompt` field.
* **Task message**: the delegation prompt Claude writes when it hands off the work. In [auto mode](/docs/en/permission-modes#eliminate-prompts-with-auto-mode), the subagent can also receive copies of your recent messages.
* **CLAUDE.md files**: every level of the [CLAUDE.md hierarchy](/docs/en/memory#how-claude-md-files-load) the main conversation loads, including `~/.claude/CLAUDE.md`, project rules, `CLAUDE.local.md`, managed policy files, and any [`AGENTS.md` files](/docs/en/memory#agents-md) loaded as project instructions. The built-in Explore, Plan, and [`web-fetch`](/docs/en/tools-reference#web-fetch-subagent) agents skip this. A subagent whose definition sets [`omitClaudeMd`](#supported-frontmatter-fields) loads only the managed policy files, or none at all when the definition comes from [managed settings](#choose-the-subagent-scope).
* **Git status**: a snapshot Claude Code reads from your repository when the subagent starts. For a subagent in [its own worktree](/docs/en/worktrees#isolate-subagents-with-worktrees) of that repository, the snapshot shows the worktree's branch, status, and recent commits. There is no snapshot outside a Git repository or when it's turned off; see [`includeGitInstructions`](/docs/en/settings-reference#includegitinstructions). Explore and Plan skip it regardless.
* **Preloaded skills**: full content of any skill named in the agent's [`skills` field](#preload-skills-into-subagents). Built-in agents don't preload skills.
* **Sibling roster**: a [system reminder](/docs/en/glossary#system-reminder) listing `main` and every other named agent in the session, each a valid `to` value for [`SendMessage`](#resume-subagents). The roster appears only when the subagent's tools include `SendMessage` and at least one other agent has a name, whether Claude named it when spawning it or it runs as an [agent team](/docs/en/agent-teams) teammate. It is a snapshot taken when the subagent starts, so agents named later don't appear.

To launch one of your own subagents without the user, project, and local CLAUDE.md files, set [`omitClaudeMd: true`](#supported-frontmatter-fields) in its frontmatter or `--agents` JSON. For Explore, Plan, and subagents with `omitClaudeMd`, a subdirectory's `CLAUDE.md` and matching [path-scoped rules](/docs/en/memory#path-specific-rules) still [load](/docs/en/memory#how-claude-md-files-load) when the subagent works with files there.

The main conversation still has your CLAUDE.md when it reads these subagents' results, so most rules don't need to reach the subagent itself. If a rule must, such as "ignore the `vendor/` directory," restate it in the prompt you give Claude when delegating.
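
This minimal sketch writes a subagent that starts without those CLAUDE.md files. The `todo-finder` name, the helper function, and the prompt body are hypothetical:

```bash theme={null}
# Hypothetical helper: write a subagent that skips user, project, and local CLAUDE.md files.
# Usage: write_todo_finder <agents-dir>
write_todo_finder() {
  mkdir -p "$1"
  cat > "$1/todo-finder.md" <<'EOF'
---
name: todo-finder
description: Lists open TODO comments in the codebase
omitClaudeMd: true
---

Search for TODO comments and report each one with its file and line.
EOF
}
```

A delegation prompt for it would carry the rule directly, for example "Use the todo-finder subagent to list open TODOs, and ignore the `vendor/` directory."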

Some main-conversation state never reaches a non-fork subagent:

* **Output style**: a non-fork subagent runs its own system prompt, so your [output style](/docs/en/output-styles) doesn't shape its responses. It does apply in a [fork](#fork-the-current-conversation).
* **Context window size**: a subagent's context window is sized by its own model, not the parent's. Delegating to a model with a smaller window gives that subagent the smaller window.

#### Resume subagents

Each subagent invocation creates a new instance rather than continuing an earlier one. To continue an existing subagent's work, ask Claude to resume it.

Resumed subagents retain their full conversation history, including all previous tool calls, results, and reasoning. If the subagent spawned [background subagents of its own](#let-subagents-spawn-their-own-subagents), that history includes the results they delivered while it ran. Before v2.1.304, a subagent that Claude messaged or resumed right after it finished could forget its most recent work.

* When a subagent completes, Claude receives its agent ID.
* For work you'll continue later, use `general-purpose` or a custom subagent. The built-in Explore and Plan agents can finish without giving Claude an ID to resume them with.
* When a subagent stops at its [`maxTurns`](#supported-frontmatter-fields) limit, Claude Code marks the returned output as partial, and Claude can resume the subagent to continue its work.

Claude uses the `SendMessage` tool with the agent's ID or name as the `to` field to resume it. `SendMessage` doesn't require [agent teams](/docs/en/agent-teams) to be enabled. Only structured team-protocol messages such as `shutdown_request` and `plan_approval_response` require them.

For example, this exchange resumes a reviewer after it completes:

```text wrap theme={null}
Use the code-reviewer subagent to review the authentication module
[Agent completes]

Resume that subagent and have it analyze the authorization logic
[Claude resumes the subagent with full context from previous conversation]
```

When Claude sends a completed subagent a message with the `SendMessage` tool, the subagent can resume in the background without a new `Agent` invocation. The same applies to a subagent that Claude stopped with the `TaskStop` tool, once its stopped run has exited. The resumed run keeps the [tool set from where the subagent first ran](#run-subagents-in-foreground-or-background) and can keep reading the [prompt cache the original run warmed](/docs/en/prompt-caching#subagents-and-the-cache).

A subagent that has the `SendMessage` tool can resume another agent the same way. In an interactive terminal session, the resumed agent then reports back to the subagent that resumed it, and that subagent waits for the result before finishing its own work. When a subagent messages an agent it reports to, such as its own launcher, Claude Code resumes that agent without redirecting its results.

A subagent you stopped yourself, with `x` in `/tasks` or an SDK `stop_task` request, doesn't auto-resume. If Claude sends it a message, the message is refused and Claude is told the agent was cancelled.

While [that subagent's row is still in the subagent panel](#run-subagents-in-foreground-or-background), type into its transcript to resume it yourself. After that, a message from Claude can auto-resume it again.

Resuming starts a new run of the agent under the same ID, so a subagent that had already failed or completed shows as running again in the task list and in the Agent SDK's task events.

`SendMessage` checks that a name still refers to the same agent it reached earlier in the conversation. If a newer agent has taken the name, such as a re-spawned background agent that reused it, Claude Code refuses the send rather than delivering it to the wrong agent, and the error reports which agent the name now reaches so Claude can retarget. To reach the earlier agent while it's still running, Claude addresses it by the agent ID it received when it spawned that agent. The check is scoped to the current conversation and resets on `/clear`.

> [!NOTE]
>
> A subagent treats messages from the agent that launched it as normal task direction, including mid-task course corrections, and acts on them within its own permission settings. A message from an agent doesn't count as your approval for a pending permission prompt.

You can also ask Claude for the agent ID if you want to reference it explicitly, or find IDs in the transcript files at `~/.claude/projects/{project}/{sessionId}/subagents/`. Each transcript is stored as `agent-{agentId}.jsonl`.
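
Because the ID is part of each file name, you can list the IDs without opening the transcripts. This is a minimal sketch with a hypothetical function name:

```bash theme={null}
# Hypothetical helper: print the agent ID of each transcript in a subagents directory.
# Usage: list_agent_ids ~/.claude/projects/{project}/{sessionId}/subagents
list_agent_ids() {
  for f in "$1"/agent-*.jsonl; do
    [ -e "$f" ] || continue       # Skip the unexpanded pattern when nothing matches.
    id=${f##*/agent-}             # Drop the directory and the agent- prefix.
    printf '%s\n' "${id%.jsonl}"  # Drop the extension.
  done
}
```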

Subagent transcripts persist independently of the main conversation:

* **Main conversation compaction**: when the main conversation compacts, subagent transcripts are unaffected. They're stored in separate files.
* **Session persistence**: subagent transcripts persist within their session. You can [resume a subagent](#resume-subagents) after restarting Claude Code by resuming the same session.
* **Automatic cleanup**: Claude Code deletes subagent transcripts after the `cleanupPeriodDays` retention period, 30 days by default, following the [retention sweep rules](/docs/en/claude-directory#cleaned-up-automatically).

##### Message a subagent by name after a restart

> [!NOTE]
>
> For a subagent that launched as a teammate, see the [agent team limitations](/docs/en/agent-teams#limitations) instead.

If Claude can't message a subagent by name after you restart Claude Code and resume the session, give Claude the subagent's agent ID instead. Names Claude gave from the main conversation since its last [compaction](/docs/en/context-window#what-survives-compaction) survive the restart. A name from before that compaction doesn't. To find the ID for a name, look for that name in the `agent-{agentId}.meta.json` files in `~/.claude/projects/{project}/{sessionId}/subagents/`.
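
That lookup can be sketched with `grep`. The function name is hypothetical:

```bash theme={null}
# Hypothetical helper: print the IDs whose metadata file mentions a name.
# Usage: find_agent_id <subagents-dir> <name>
find_agent_id() {
  # -l prints matching file names; -F treats the name as literal text.
  grep -lF "$2" "$1"/agent-*.meta.json |
    sed -e 's|.*/agent-||' -e 's|\.meta\.json$||'
}
```

If more than one agent used the name, the function can print several IDs, so check the matching transcripts to pick the right one.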

After one message by ID, the subagent's name works again, unless a newer agent has taken that name. Before v2.1.299, no name survived a restart, and a send by name was refused even when the agent ID still worked.

#### Auto-compaction

Subagents support automatic compaction. Compaction triggers as the subagent's own context approaches the [auto-compact window](/docs/en/model-config#context-window-and-auto-compaction), and `CLAUDE_AUTOCOMPACT_PCT_OVERRIDE` applies to subagents as well. See [environment variables](/docs/en/env-vars) for when the override takes effect.

Compaction events are logged in subagent transcript files:

```json theme={null}
{
  "type": "system",
  "subtype": "compact_boundary",
  "compactMetadata": {
    "trigger": "auto",
    "preTokens": 167189
  }
}
```

The `preTokens` value shows how many tokens were used before compaction occurred.
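
To see when a subagent compacted, you can pull these values out of its transcript. This sketch uses a hypothetical function name and assumes each event is written on a single line of the `.jsonl` file:

```bash theme={null}
# Hypothetical helper: print preTokens for each compaction event in a transcript.
# Usage: compaction_sizes <agent-{agentId}.jsonl>
compaction_sizes() {
  # Assumption: one JSON object per line, so the subtype and preTokens share a line.
  grep '"compact_boundary"' "$1" |
    sed -n 's/.*"preTokens": *\([0-9][0-9]*\).*/\1/p'
}
```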

##### Set the auto-compact window for one subagent

To make one subagent compact earlier than it otherwise would, set `autoCompactWindow` in its [frontmatter](#supported-frontmatter-fields) to a token count of `100000` or more. Requires Claude Code v2.1.296 or later.

This frontmatter sets `autoCompactWindow` to 200,000 tokens for a subagent that reads long log files:

```yaml theme={null}
---
name: log-reader
description: Reads long log files and reports the errors it finds
autoCompactWindow: 200000
---
```

Write the value as a plain integer such as `200000`. To check whether Claude Code ignored your value, run `claude --debug` in your shell and search the [debug log](#supported-frontmatter-fields) for `invalid autoCompactWindow`.

If the value is `100000` or more and you still see no change, check for these causes:

* **The value isn't below the [auto-compact window](/docs/en/model-config#context-window-and-auto-compaction) the subagent would otherwise inherit**: to compact earlier, set a value below that window.
* **You run the whole session as this subagent with `--agent` or the `agent` setting**: the field has no effect there. To set the session's window, see [Set the auto-compact window](/docs/en/model-config#set-the-auto-compact-window).

If you also set [`CLAUDE_CODE_AUTO_COMPACT_WINDOW`](/docs/en/env-vars#variables), the subagent uses the lowest of the `autoCompactWindow` value, the model's context window, and the window the variable sets. Before v2.1.312, the field had no effect while the variable set the window.
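
That rule amounts to taking a minimum. In this sketch the function name and the sample token counts are hypothetical, and the `autoCompactWindow` value is assumed to be valid:

```bash theme={null}
# Hypothetical model of the window a subagent uses when all three values are set.
# Usage: effective_window <autoCompactWindow> <model-window> <variable-window>
effective_window() {
  lowest=$1   # Assumption: a valid value of 100000 or more.
  for w in "$2" "$3"; do
    if [ "$w" -lt "$lowest" ]; then
      lowest=$w
    fi
  done
  echo "$lowest"
}

# Sample values: the window the variable sets is the lowest of the three.
effective_window 200000 1000000 150000   # prints 150000
```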

## Fork the current conversation

> [!NOTE]
>
> When [agent view is turned off](/docs/en/agent-view#turn-off-agent-view), `/subtask` isn't available and `/fork` starts the forked subagent instead; otherwise `/fork` copies the whole session into a new [background session](/docs/en/agent-view#from-inside-a-session).

A fork is a subagent that inherits the entire conversation so far instead of starting fresh. Use a fork when any other subagent would need too much background to be useful, or when you want to try several approaches in parallel from the same starting point.

* **Input**: a fork sees the same system prompt, tools, [model](#which-model-a-nested-subagent-runs-on), and message history as its parent conversation
* **Output**: the fork's own tool calls stay out of its parent conversation and only its final result comes back

Claude can start a fork on its own while fork mode is on, as it is by default. To stop forks, see [Turn fork mode off](#turn-fork-mode-on-or-off).

You can start a fork yourself with `/subtask` followed by a task, whether or not fork mode is on. Claude Code names the fork from the first words of the task. The following example forks the conversation to draft test cases while you continue with the implementation in the main session:

```text wrap theme={null}
/subtask draft unit tests for the parser changes so far
```

The fork appears in a panel below your prompt and runs in the background while you keep working. When it finishes, its result arrives as a message in your main conversation.

### Observe and steer running forks

Running forks appear in a panel below the prompt input, with one row for the main session and one for each fork.

When a fork finishes successfully, Claude Code removes its row. When a fork fails or you stop it, Claude Code keeps its row for 30 seconds, [the same as for any other background subagent](#run-subagents-in-foreground-or-background).

Use these keys to interact with the panel:

| Key | Action |
| :- | :- |
| `↑` / `↓` | Move between rows |
| `Enter` | Open the selected fork's transcript and send it follow-up messages |
| `x` | Stop the selected fork if it's running, or dismiss its row if it's no longer running. On the main session row, or on the row of the fork whose transcript you opened with `Enter`, `x` types into the prompt instead |
| `Esc` | Return focus to the prompt input |

With a fork's or subagent's transcript open, follow-up messages and [skills](/docs/en/skills) go to that agent. On Claude Code v2.1.314 or later, [`/btw`](/docs/en/interactive-mode#ask-btw-about-a-subagent) answers from the open transcript. Other built-in commands go to your main conversation, with these safeguards:

* `/compact`, `/clear`, and `/rewind` act on the main conversation, so Claude Code asks you to confirm before running one of them from this view.
* `/model` and `/fast` set the main conversation's model and fast mode, so they don't run from this view.

To have the viewed agent read your message before the work it's waiting on finishes, send it with [`Ctrl+Enter` or `Ctrl+X Ctrl+S`](/docs/en/keybindings#chat-actions). Any shell command or subagent the agent is waiting on that can move to the [background](/docs/en/tools-reference#background-commands) moves there and keeps running. When the agent is writing a response, or waiting on work that can't move to the background, it keeps going and reads your message once that finishes. Requires Claude Code v2.1.286 or later.

### How forks differ from other subagents

| | Fork | Non-fork subagent |
| :- | :- | :- |
| Context | Full conversation history | Fresh context with the prompt you pass |
| System prompt and tools | Same as the parent conversation | From the subagent's [definition file](#write-subagent-files), [filtered for background runs](#available-tools) |
| Model | Same as the [parent conversation](#which-model-a-nested-subagent-runs-on) | Follows the [subagent model order](#choose-a-model) |
| Prompt cache | Shared with the parent conversation | Separate cache |

Because a fork's system prompt and tool definitions are identical to the parent's, its first request reuses the parent's [prompt cache](/docs/en/prompt-caching#subagents-and-the-cache). As a result, a fork costs less than a fresh subagent for tasks that need the same context.
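
The following sketch shows the arithmetic behind that saving for a single first request. The token counts and rates are hypothetical placeholders rather than real prices, and the model ignores output tokens and any cost of writing to the cache.

```bash theme={null}
# All values below are hypothetical placeholders, not real prices.
shared_tokens=50000  # context that both agents need for the task
task_tokens=500      # new instructions for this task
full_rate=10         # cost units per uncached input token
cached_rate=1        # cost units per cached input token

# A fork reads the shared context from the parent's cache.
fork_cost=$((shared_tokens * cached_rate + task_tokens * full_rate))

# A fresh subagent has its own cache, so it pays the full rate for everything.
fresh_cost=$(((shared_tokens + task_tokens) * full_rate))

echo "fork: $fork_cost units"    # fork: 55000 units
echo "fresh: $fresh_cost units"  # fresh: 505000 units
```

The comparison can flip when the task doesn't need the shared context, because a fresh subagent then skips those tokens entirely.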

When Claude spawns a fork through the Agent tool, it can pass `isolation: "worktree"` so the fork's file edits are written to a separate git worktree instead of your checkout. A fork can't spawn further forks.
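
To see what worktree isolation means in practice, you can reproduce the effect with plain git. This sketch doesn't show how Claude Code creates its worktrees; the directory names, branch name, and file are hypothetical.

```bash theme={null}
# Build a throwaway repository. All names here are hypothetical.
demo=$(mktemp -d)
git init -q "$demo/checkout"
echo "original" > "$demo/checkout/notes.txt"
git -C "$demo/checkout" add notes.txt
git -C "$demo/checkout" -c user.name=demo -c user.email=demo@example.com \
  commit -q -m "Initial commit"

# Add a second working tree on its own branch.
git -C "$demo/checkout" worktree add -q -b fork-work "$demo/fork-tree"

# Edit the file only in the second working tree.
echo "edited in worktree" > "$demo/fork-tree/notes.txt"

cat "$demo/checkout/notes.txt"   # original
cat "$demo/fork-tree/notes.txt"  # edited in worktree
```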

### Turn fork mode off

Fork mode lets Claude start forks without being asked. To prevent that, add a deny rule or turn fork mode off:

* **Stop forks only**: add `"Agent(fork)"` to `permissions.deny` in your [settings](#disable-specific-subagents).
* **Turn fork mode off**: set `CLAUDE_CODE_FORK_SUBAGENT` to `0`, following the steps in [Let Claude wait for a subagent](#let-claude-wait-for-a-subagent).
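
The two options might look like the following sketch. `print_fork_deny_rule` is a hypothetical helper that prints the fragment so you can merge it into your settings by hand, and the `export` line assumes you launch Claude Code from the same shell.

```bash theme={null}
# Option 1: print_fork_deny_rule is a hypothetical helper.
# It only prints the fragment; merge it into your existing settings file.
print_fork_deny_rule() {
  cat <<'EOF'
{
  "permissions": {
    "deny": ["Agent(fork)"]
  }
}
EOF
}
print_fork_deny_rule

# Option 2: turn fork mode off.
# Assumption: Claude Code is started from this shell and inherits the variable.
export CLAUDE_CODE_FORK_SUBAGENT=0
```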

While fork mode is on in an interactive terminal, VS Code, or desktop session on your machine, Claude also can't [wait for a subagent](#run-subagents-in-foreground-or-background) other than [`web-fetch`](/docs/en/tools-reference#web-fetch-subagent). Fork mode is on by default from Claude Code v2.1.302, or from v2.1.232 in interactive terminal sessions.

## Example subagents

These examples show how to combine descriptions, tool access, models, and hooks in a subagent. Use them as starting points, or ask Claude to generate a customized version.

> [!TIP]
>
> **Best practices:**
>
> * **Design focused subagents:** each subagent should excel at one specific task
> * **Write descriptions that single out one subagent:** Claude uses the description to decide when to delegate. Make each description specific enough to route to the right subagent, and keep the combined set within the [15,000-token description budget](#understand-automatic-delegation)
> * **Limit tool access:** grant only the tools the task needs, which improves security and keeps the subagent focused
> * **Check into version control:** share project subagents with your team
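
To get a rough sense of how much of the description budget a directory uses, you can estimate it from the definition files. This is an approximation: `estimate_description_tokens` is a hypothetical helper, about 2.5 characters per token is the rough ratio for the current tokenizer rather than an exact count, and each `description` is assumed to fit on one line.

```bash theme={null}
# estimate_description_tokens is a hypothetical helper.
# Reads single-line description fields and counts about 2.5 characters per token.
estimate_description_tokens() {
  chars=$(sed -n 's/^description:[[:space:]]*//p' "$1"/*.md 2> /dev/null | wc -m | tr -d ' ')
  echo $((chars * 2 / 5))
}

echo "About $(estimate_description_tokens .claude/agents) of 15000 tokens"
```

The limit applies to the combined descriptions, so add up the estimates for every directory that holds your subagents.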

### Code reviewer

A subagent that reviews code. Its tool list omits Edit and Write, but it isn't read-only: it can still change files through Bash.

```markdown theme={null}
---
name: code-reviewer
description: Expert code review specialist. Proactively reviews code for quality, security, and maintainability. Use immediately after writing or modifying code.
tools: Read, Grep, Glob, Bash
model: inherit
---

You are a senior code reviewer ensuring high standards of code quality and security.

When invoked:
1. Run git diff to see recent changes
2. Focus on modified files
3. Begin review immediately

Review checklist:
- Code is clear and readable
- Functions and variables are well-named
- No duplicated code
- Proper error handling
- No exposed secrets or API keys
- Input validation implemented
- Good test coverage
- Performance considerations addressed

Provide feedback organized by priority:
- Critical issues (must fix)
- Warnings (should fix)
- Suggestions (consider improving)

Include specific examples of how to fix issues.
```
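
If you want the reviewer to run git commands but nothing else, one option is an allowlist check inside a `PreToolUse` hook. This is a minimal sketch: `check_review_command` and its list of commands are hypothetical, so adjust them to your workflow.

```bash theme={null}
# check_review_command is a hypothetical helper with an assumed allowlist.
# It returns 0 for an exact match and 2 (the blocking exit code) otherwise.
check_review_command() {
  case "$1" in
    "git diff" | "git diff --staged" | "git status" | "git log --oneline -20")
      return 0
      ;;
    *)
      echo "Blocked: only allowlisted git commands can run." >&2
      return 2
      ;;
  esac
}
```

Exact matching rejects chained commands such as `git diff; rm notes.txt`, which a prefix match would accept. To use it, read the command from the hook input as the [database query validator](#database-query-validator) script does, then exit with the function's status.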

### Debugger

A subagent that can both analyze and fix issues. Unlike the code reviewer, this one includes Edit because fixing bugs requires modifying code.

```markdown theme={null}
---
name: debugger
description: Debugging specialist for errors, test failures, and unexpected behavior. Use proactively when encountering any issues.
tools: Read, Edit, Bash, Grep, Glob
---

You are an expert debugger specializing in root cause analysis.

When invoked:
1. Capture error message and stack trace
2. Identify reproduction steps
3. Isolate the failure location
4. Implement minimal fix
5. Verify solution works

Debugging process:
- Analyze error messages and logs
- Check recent code changes
- Form and test hypotheses
- Add strategic debug logging
- Inspect variable states

For each issue, provide:
- Root cause explanation
- Evidence supporting the diagnosis
- Specific code fix
- Testing approach
- Prevention recommendations

Focus on fixing the underlying issue, not the symptoms.
```

### Data scientist

A domain-specific subagent for data analysis work. It explicitly sets `model: sonnet` for more capable analysis.

```markdown theme={null}
---
name: data-scientist
description: Data analysis expert for SQL queries, BigQuery operations, and data insights. Use proactively for data analysis tasks and queries.
tools: Bash, Read, Write
model: sonnet
---

You are a data scientist specializing in SQL and BigQuery analysis.

When invoked:
1. Understand the data analysis requirement
2. Write efficient SQL queries
3. Use BigQuery command line tools (bq) when appropriate
4. Analyze and summarize results
5. Present findings clearly

Key practices:
- Write optimized SQL queries with proper filters
- Use appropriate aggregations and joins
- Include comments explaining complex logic
- Format results for readability
- Provide data-driven recommendations

For each analysis:
- Explain the query approach
- Document any assumptions
- Highlight key findings
- Suggest next steps based on data

Always ensure queries are efficient and cost-effective.
```

### Database query validator

A subagent with Bash access whose hook blocks commands that contain common SQL write keywords. Writes that don't contain one of those keywords still get through, so connect with a read-only database user. Use a `PreToolUse` hook like this when you need finer control than the `tools` field provides.

```markdown theme={null}
---
name: db-reader
description: Execute read-only database queries. Use when analyzing data or generating reports.
tools: Bash
hooks:
  PreToolUse:
    - matcher: "Bash"
      hooks:
        - type: command
          command: "./scripts/validate-readonly-query.sh"
---

You are a database analyst with read-only access. Execute SELECT queries to answer questions about the data.

When asked to analyze data:
1. Identify which tables contain the relevant data
2. Write efficient SELECT queries with appropriate filters
3. Present results clearly with context

You cannot modify data. If asked to INSERT, UPDATE, DELETE, or modify schema, explain that you only have read access.
```

Claude Code [passes hook input as JSON](/docs/en/hooks#pretooluse-input) to hook commands on stdin. The validation script reads this JSON, extracts the command, and checks it against a list of SQL write keywords. If it finds one, the script writes an error message for Claude to stderr and [exits with code 2](/docs/en/hooks#exit-code-2-behavior-per-event) to block the command.

Create the validation script anywhere in your project, as long as its path matches the `command` field in your hook configuration. The script requires `jq`:

```bash theme={null}
#!/bin/bash
# Blocks SQL write operations, allows SELECT queries

# Read JSON input from stdin
INPUT=$(cat)

# Extract the command field from tool_input using jq
# Exit 2 if jq can't read the input.
# A missing command becomes an empty string, so the script doesn't block the call.
COMMAND=$(echo "$INPUT" | jq -er '.tool_input.command // ""') || { echo "Blocked: can't read hook input" >&2; exit 2; }

if [ -z "$COMMAND" ]; then
  exit 0
fi

# Block write operations (case-insensitive)
if echo "$COMMAND" | grep -iE '\b(INSERT|UPDATE|DELETE|DROP|CREATE|ALTER|TRUNCATE|REPLACE|MERGE)\b' > /dev/null; then
  echo "Blocked: Write operations not allowed. Use SELECT queries only." >&2
  exit 2
fi

exit 0
```
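
Keyword matching looks only at the command text, so it can both miss writes and block harmless reads. The following sketch applies the same pattern to a few sample commands; `classify`, the use of `psql`, and the table and file names are hypothetical.

```bash theme={null}
# classify is a hypothetical helper that reuses the script's keyword pattern.
classify() {
  if printf '%s\n' "$1" | grep -iE '\b(INSERT|UPDATE|DELETE|DROP|CREATE|ALTER|TRUNCATE|REPLACE|MERGE)\b' > /dev/null; then
    echo "blocked"
  else
    echo "allowed"
  fi
}

# Sample commands below are hypothetical.
classify "psql -c 'DELETE FROM users'"                       # blocked
classify "psql -c 'SELECT updated_at FROM users'"            # allowed (whole words only)
classify "psql -f cleanup.sql"                               # allowed (the SQL is in a file)
classify "psql -c 'GRANT ALL ON users TO intern'"            # allowed (GRANT isn't listed)
classify "psql -c 'SELECT REPLACE(name, a, b) FROM users'"   # blocked (a read, but it matches)
```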

On macOS and Linux, make the script executable:

```bash theme={null}
chmod +x ./scripts/validate-readonly-query.sh
```
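
You can try the script outside Claude Code by piping it sample input. This sketch uses a hypothetical `try_hook` helper that sends only the `tool_input.command` field the script reads, and it assumes the sample command has no double quotes or backslashes, since it doesn't escape JSON.

```bash theme={null}
# try_hook is a hypothetical helper: it prints the hook script's exit code.
# Assumption: $2 contains no double quotes or backslashes.
try_hook() {
  rc=0
  printf '{"tool_input":{"command":"%s"}}' "$2" | "$1" 2> /dev/null || rc=$?
  echo "$rc"
}

hook=./scripts/validate-readonly-query.sh
if [ -x "$hook" ]; then
  try_hook "$hook" "psql -c 'SELECT * FROM users'"
  try_hook "$hook" "psql -c 'DROP TABLE users'"
fi
```

With `jq` installed, the `SELECT` command should print `0` and the `DROP` command should print `2`.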

On Windows, write the validation script in PowerShell and add `shell: powershell` to the hook entry. See [running hooks in PowerShell](/docs/en/hooks#windows-powershell-tool).

> [!NOTE]
>
> The system prompt tells the subagent to refuse write requests, so the hook is a backstop. If a command contains one of the keywords in the script, Claude Code blocks the command and the subagent sees the `Blocked: Write operations not allowed. Use SELECT queries only.` message.
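
A read-only database user enforces the restriction in the database itself. The following sketch assumes PostgreSQL with tables in the `public` schema; `readonly_role_sql`, the role name, and the database name are hypothetical, and authentication setup is left out.

```bash theme={null}
# readonly_role_sql is a hypothetical helper that prints PostgreSQL statements.
# $1 is the role name and $2 is the database name. Assumes the public schema.
readonly_role_sql() {
  cat <<EOF
CREATE ROLE $1 LOGIN;
GRANT CONNECT ON DATABASE $2 TO $1;
GRANT USAGE ON SCHEMA public TO $1;
GRANT SELECT ON ALL TABLES IN SCHEMA public TO $1;
ALTER DEFAULT PRIVILEGES IN SCHEMA public GRANT SELECT ON TABLES TO $1;
EOF
}

# Print the statements for review. Both names are hypothetical.
readonly_role_sql db_reader analytics
```

After reviewing the output, run it as a database administrator. The default privileges apply only to tables that the role running the statement creates later, and privileges already granted to `PUBLIC` still apply to the new role, so check those as well.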

## Next steps

Now that you understand subagents, explore these related features:

* [Distribute subagents with plugins](/docs/en/plugins/components#agents) to share subagents across teams or projects
* [Run Claude Code programmatically](/docs/en/headless) with the Agent SDK for CI/CD and automation
* [Use MCP servers](/docs/en/mcp) to give subagents access to external tools and data