# Troubleshooting
Source: https://code.claude.com/docs/en/troubleshooting

Fix high CPU or memory usage, hangs, auto-compact thrashing, and search problems in Claude Code, and find the right page for other issues.

This page covers performance, stability, and search problems once Claude Code is running.

The following table shows which page covers other issues:

| Symptom | Go to |
| :- | :- |
| `command not found`, install fails, PATH issues, `EACCES`, TLS errors | [Troubleshoot installation and login](/docs/en/troubleshoot-install) |
| Update or install download fails with `The connection dropped while downloading the update` or `aborted` | [Troubleshoot installation and login](/docs/en/troubleshoot-install#the-connection-dropped-while-downloading-the-update) |
| Update or install fails with `Release verification failed for Claude Code` | [Troubleshoot installation and login](/docs/en/troubleshoot-install#release-verification-failed) |
| Session footer shows `Auto-update failed · Run claude doctor` in red | [Troubleshoot installation and login](/docs/en/troubleshoot-install#auto-update-failed) |
| Login loops, OAuth errors, `403 Forbidden`, "organization disabled", Amazon Bedrock, Google Cloud's Agent Platform, or Microsoft Foundry credentials | [Troubleshoot installation and login](/docs/en/troubleshoot-install#login-and-authentication) |
| Settings not applying, hooks not firing, MCP servers not loading | [Debug your configuration](/docs/en/debug-your-config) |
| Session started in auto mode, or Claude edits files and runs commands without asking | [Which mode a session starts in](/docs/en/permission-modes#which-mode-a-session-starts-in) |
| After you update Claude Code or the Agent SDK, tool calls are denied in `claude -p` or SDK runs that don't pass `--permission-mode`, `permissionMode`, or `permission_mode` | [Tool calls denied in `claude -p` and Agent SDK runs](/docs/en/permission-modes#which-mode-a-non-interactive-run-starts-in) |
| `API Error: 5xx`, `529 Overloaded`, `429`, request validation errors | [Error reference](/docs/en/errors) |
| `model not found` or `you may not have access to it` | [Error reference](/docs/en/errors#theres-an-issue-with-the-selected-model) |
| A command Claude runs fails with `Disk full:`, `Disk quota used up:`, `Nearly out of inodes:`, `disk quota is used up (EDQUOT)`, `Your disk quota is full`, `is full (ENOSPC)`, or `Command output was lost` | [Error reference](/docs/en/errors#disk-quota-or-temp-filesystem-is-full) |
| VS Code extension not connecting or detecting Claude | [VS Code integration](/docs/en/vs-code-troubleshooting#fix-common-issues) |
| `Claude Code process exited with code 1` in VS Code or an SDK app | [Error reference](/docs/en/errors#claude-code-process-exited-with-code-n) |
| JetBrains plugin or IDE not detected | [JetBrains integration](/docs/en/jetbrains#troubleshooting) |
| High CPU or memory, slow responses, hangs, search not finding files | [Performance and stability](#performance-and-stability) below |

If you're not sure which applies, run `/doctor` inside Claude Code for an automated check of your installation, settings, extensions, and context usage; it proposes fixes it can apply after you confirm. If `claude` won't start at all, run `claude doctor` from your shell instead. Run `/mcp` to check MCP server status.

## Performance and stability

These sections cover resource usage, responsiveness, terminal display, clipboard, and search problems.

### High CPU or memory usage

Claude Code works with most development environments but can use significant CPU and memory when processing large codebases. If you're seeing performance problems:

1. Use `/compact` regularly to reduce context size. If it returns `Not enough messages to compact.`, the conversation has too few turns to summarize. That can happen even with a full context, when a single large paste filled it
2. Close and restart Claude Code between major tasks
3. Consider adding large build directories to your `.gitignore` file
4. Restart with [`claude --safe-mode`](/docs/en/cli-reference#cli-flags) to check whether a plugin, MCP server, or hook is the source. If usage drops, see [Debug your configuration](/docs/en/debug-your-config#test-against-a-clean-configuration) to find which one
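
For step 3, the following minimal Bash sketch adds directories to `.gitignore` without duplicating lines that are already there. The `ignore_once` helper is hypothetical, not part of Claude Code, and the directory names in the usage note are assumptions to replace with your project's own build output.

```bash
# Hypothetical helper: append each pattern to an ignore file unless that exact line exists.
# Usage: ignore_once FILE PATTERN...
ignore_once() {
  local file="$1" pattern
  shift
  touch "$file"
  # If the last line has no trailing newline, add one so the next pattern gets its own line.
  if [ -n "$(tail -c 1 "$file")" ]; then
    echo >> "$file"
  fi
  for pattern in "$@"; do
    # -x matches whole lines, -F treats the pattern as literal text.
    if ! grep -qxF -- "$pattern" "$file"; then
      printf '%s\n' "$pattern" >> "$file"
    fi
  done
}
```

From the repository root, you might run `ignore_once .gitignore node_modules/ dist/ build/`. Running it again leaves the file unchanged.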

If a session's heap memory passes 2.5 GB, a critical memory usage warning appears. To free the memory, restart Claude Code and run [`claude --continue`](/docs/en/cli-reference#cli-flags) to resume the conversation in a fresh process.

Outside [fullscreen rendering](/docs/en/fullscreen), running `/compact` frees memory too. The warning disappears once memory use drops back below 2.5 GB.

#### Capture a heap snapshot

If memory usage stays high after you compact and restart Claude Code, run `/heapdump` to find what's holding the memory. Type it in full, because it's [hidden from the command menu](/docs/en/commands#how-the-command-menu-matches-what-you-type).

The command writes two files to `~/Desktop`, or to your home directory if that folder doesn't exist:

* `<session-id>.heapsnapshot`: a JavaScript heap snapshot
* `<session-id>-diagnostics.json`: a memory breakdown

On Claude Code v2.1.359 or later, the snapshot omits message text. To see the text that's using the memory, make sure [Remote Control](/docs/en/remote-control) is off, then run `/heapdump --with-text` in a terminal session.

> [!WARNING]
>
> Don't share the `.heapsnapshot` file or attach it to a public issue. It includes names from your data, such as file names. If you add `--with-text` or use an earlier version, it also contains your full conversation and credentials.

The command also prints a summary in the conversation. It shows the process's total memory, how much of it is in the JS heap, and how much sits outside the heap, and it lists any leak indicators, such as a high memory growth rate or an unusually high number of open handles. It also says whether most memory is in the JS heap, which the snapshot captures, or in native memory, which it doesn't.

Report the output or investigate it yourself:

* **Report it**: open a [GitHub issue](https://github.com/anthropics/claude-code/issues) and attach only the `-diagnostics.json` file, which carries the statistics behind the printed summary and no conversation content or credentials
* **Investigate it yourself**: if the summary says most memory is JS heap, open the `.heapsnapshot` file in Chrome DevTools under Memory → Load and sort by retained size to see what's holding the memory

If the summary says most memory is native, the snapshot can't show it; include the summary's leak indicators in your report instead.
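
If you've run `/heapdump` more than once, this Bash sketch prints the path of the newest diagnostics file, which is the one to attach to a report. It follows the location and file names described above; the `latest_diagnostics` helper is hypothetical, and it assumes no unrelated files in that folder end in `-diagnostics.json`.

```bash
# Hypothetical helper: print the newest /heapdump diagnostics file.
# It never matches the .heapsnapshot file, which must not be shared.
latest_diagnostics() {
  local dir="$HOME/Desktop" newest="" file
  # /heapdump falls back to the home directory when ~/Desktop doesn't exist.
  [ -d "$dir" ] || dir="$HOME"
  # Assumption: only /heapdump writes *-diagnostics.json files here.
  for file in "$dir"/*-diagnostics.json; do
    [ -e "$file" ] || continue   # skip the literal pattern when nothing matches
    if [ -z "$newest" ] || [ "$file" -nt "$newest" ]; then
      newest="$file"
    fi
  done
  if [ -z "$newest" ]; then
    echo "No diagnostics file found in $dir" >&2
    return 1
  fi
  printf '%s\n' "$newest"
}
```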

### Large tables are cut off in the terminal

A Markdown table with more than 200 rows renders its first 200 rows followed by a `… N more rows not shown` line. Only the display is capped: the full table stays in the conversation, and [`/copy`](/docs/en/commands) copies every row. For a table too large to read in the terminal, ask Claude to write it to a file instead. Before v2.1.208, Claude Code rendered every row, so resuming a session that contained a very large table could stall while it re-rendered.
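
To check that the file Claude wrote holds the whole table, you can count its data rows and compare the result with 200 plus the `N` from the truncation line. This is a minimal sketch with a hypothetical `table_rows` helper. It assumes the file contains one table and every table line starts with `|`.

```bash
# Hypothetical helper: count the data rows of a single Markdown table in a file.
# Assumption: every table line starts with "|"; the header and separator lines are subtracted.
table_rows() {
  awk '/^\|/ { n++ } END { print (n > 2 ? n - 2 : 0) }' "$1"
}
```

For a hypothetical file named `table.md`, run `table_rows table.md`, then read it with `less -S table.md` so wide rows scroll sideways instead of wrapping.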

### Auto-compaction stops with a thrashing error

If you see `Autocompact is thrashing: the context refilled to the limit...`, automatic compaction succeeded but the context immediately refilled to the limit several times in a row. One cause is a large file or tool output.

To recover:

1. Ask Claude to read the oversized file in smaller chunks, such as a specific line range or function, instead of the whole file
2. Run `/compact` with a focus that drops the large output, for example `/compact keep only the plan and the diff`
3. Move the large-file work to a [subagent](/docs/en/sub-agents) so it runs in a separate context window
4. Run `/autocompact` at the Claude Code prompt. If you see `auto (400k tokens)`, run `/autocompact 1M` to [raise the auto-compact window to 1M](/docs/en/model-config#compaction-near-400k-on-a-1m-model), then resend your prompt
5. Run `/clear` if the earlier conversation is no longer needed
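
For step 1, the sketch below splits a file into line ranges that you can ask Claude to read one at a time. The `chunk_ranges` helper is hypothetical, and the default of 200 lines per chunk is an assumption; files with very long lines may need smaller chunks.

```bash
# Hypothetical helper: print "start-end" line ranges that cover a file.
# Usage: chunk_ranges FILE [LINES_PER_CHUNK]   (the default of 200 is an arbitrary choice)
chunk_ranges() {
  local file="$1" size="${2:-200}" start=1 end total
  # awk counts a final line even when it has no trailing newline.
  total=$(awk 'END { print NR }' "$file")
  while [ "$start" -le "$total" ]; do
    end=$((start + size - 1))
    # The last range stops at the end of the file.
    if [ "$end" -gt "$total" ]; then
      end="$total"
    fi
    echo "$start-$end"
    start=$((end + 1))
  done
}
```

For a 450-line file, the default size prints `1-200`, `201-400`, and `401-450`.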

If the error comes back after a `/clear`, run [`/context`](/docs/en/debug-your-config#see-what-loaded-into-context) and compare the `Messages` row with the rows above it:

* **`Messages` is the largest row**: a file or tool output in the new conversation is refilling the window, so work through steps 1 to 3 again
* **The other rows together are larger**: what loads at session start leaves too little room to work in, so [trim what loads at startup](/docs/en/errors#prompt-is-too-long)

### Command hangs or freezes

If Claude Code seems unresponsive:

1. Press `Ctrl+C` to try to cancel the current operation
2. If it stays unresponsive, close the terminal and open a new one

After a restart, run `claude --resume` in the same directory to pick the session back up.

### Garbled or corrupted text in an editor's integrated terminal

If characters render as boxes, smears, or the wrong glyphs when running Claude Code in the VS Code, Cursor, or Devin Desktop integrated terminal, the terminal's GPU renderer is likely the cause. Run `/terminal-setup` inside Claude Code to set `terminal.integrated.gpuAcceleration` to `"off"`, or set it manually in your editor settings and reload the window. See [Terminal configuration](/docs/en/terminal-config) for the other settings `/terminal-setup` writes.
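
To make the change by hand, a minimal sketch of the entry looks like this, assuming your editor keeps its user settings in a VS Code-style `settings.json`. Merge the key into the existing object rather than replacing the file.

```json
{
  "terminal.integrated.gpuAcceleration": "off"
}
```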

### Stray `>0q` at startup or `>4m` after exit

These characters are the tail ends of two control sequences that Claude Code sends. Terminals built on a VTE library older than 0.53 print them as text. To stop the stray text, [update Claude Code](/docs/en/setup#update-claude-code) to v2.1.301 or later, which skips both sequences when it identifies such a terminal.

If the text remains, print the VTE version from the terminal's shell:

```bash
echo "$VTE_VERSION"
```

On a VTE-based terminal, a result below `5300` means the library is older than 0.53, so update or replace the terminal to get VTE 0.53 or later. For any other result, see [Get more help](#get-more-help).
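
The same check can be scripted. This sketch uses a hypothetical `vte_status` helper and the `5300` threshold above. It reports an empty or non-numeric value as unknown, on the assumption that the terminal isn't VTE-based or the variable didn't reach this shell.

```bash
# Hypothetical helper: compare a VTE_VERSION value with 5300 (VTE 0.53).
vte_status() {
  case "$1" in
    # Assumption: empty or non-numeric means the version can't be determined.
    '' | *[!0-9]*)
      echo "unknown"
      ;;
    *)
      if [ "$1" -lt 5300 ]; then
        echo "older than 0.53"
      else
        echo "0.53 or later"
      fi
      ;;
  esac
}

vte_status "${VTE_VERSION:-}"
```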

### Mouse wheel scrolls one line at a time in fullscreen rendering

In [fullscreen rendering](/docs/en/fullscreen), Claude Code scrolls the conversation itself rather than leaving it to your terminal. If each wheel notch moves fewer lines than you want, run `/scroll-speed` to raise the number of lines per notch and save it, or set the `CLAUDE_CODE_SCROLL_SPEED` environment variable. Neither takes effect in the JetBrains IDE terminal, where Claude Code applies its own scroll handling. See [Mouse wheel scrolling](/docs/en/fullscreen#mouse-wheel-scrolling) for the values each accepts.
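
As a minimal sketch of the environment variable route, export it in the shell you start `claude` from. The value `3` is an assumption for illustration, so check it against the accepted values first.

```bash
# Assumption: 3 is an example value, not a documented default.
# Export it so that claude, started from this shell, inherits it.
export CLAUDE_CODE_SCROLL_SPEED=3
```

Add the line to your shell profile to keep it across terminal sessions.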

To move faster without changing the speed, press `PgUp` and `PgDn` to scroll half a screen at a time. To use your terminal's native scrollback instead, run `/tui default` to switch to the classic renderer.

### Clipboard commands such as `pbcopy` fail inside the sandbox

When [sandboxing](/docs/en/sandboxing) is on, clipboard utilities such as `pbcopy`, `xclip`, and `wl-copy` can fail to reach the system clipboard from inside a sandboxed Bash command, leaving your clipboard unchanged after Claude pipes text to them.

To put Claude's output on your clipboard, ask Claude to print the content in its response, then run [`/copy`](/docs/en/commands). `/copy` writes to the clipboard from the Claude Code process itself rather than from a sandboxed command, so sandboxing doesn't block it. It can copy a single code block instead of the whole response. It also writes what it copied to a file and prints the path, which gives you a fallback when the clipboard write doesn't reach your terminal, for example over SSH.

Adding `pbcopy *`, `wl-copy *`, or `xclip *` to [`excludedCommands`](/docs/en/settings-reference#sandbox-excludedcommands) doesn't, on its own, take the call out of the sandbox when Claude pipes text to one of these tools.
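
One way to use the fallback file that `/copy` writes is to send it to the clipboard from your own shell, outside the sandbox. This sketch defines a hypothetical `to_clipboard` helper that picks whichever of the three tools is available; treating a set `WAYLAND_DISPLAY` as the sign of a Wayland session is an assumption.

```bash
# Hypothetical helper: copy standard input to the local clipboard.
# Run it in your own shell, not through a sandboxed command.
to_clipboard() {
  if command -v pbcopy >/dev/null 2>&1; then
    pbcopy                          # macOS
  elif [ -n "${WAYLAND_DISPLAY:-}" ] && command -v wl-copy >/dev/null 2>&1; then
    wl-copy                         # assumption: WAYLAND_DISPLAY marks a Wayland session
  elif command -v xclip >/dev/null 2>&1; then
    xclip -selection clipboard      # X11; the default selection is PRIMARY, not the clipboard
  else
    echo "No clipboard tool found" >&2
    return 1
  fi
}
```

With `COPY_PATH` as a placeholder for the path `/copy` printed, run `to_clipboard < COPY_PATH`. If Claude Code runs on a remote machine, run `ssh user@host cat COPY_PATH | to_clipboard` on your local machine, replacing `user@host` with your own login.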

### Copied text doesn't reach your local clipboard over SSH

When Claude Code runs on a remote machine over SSH, it can't run a clipboard tool on your local machine. Outside tmux, when you select text in [fullscreen rendering](/docs/en/fullscreen) or run `/copy`, Claude Code sends the text to your terminal as an OSC 52 escape sequence instead. Your terminal decides whether to put it on your clipboard.

Some terminals don't act on OSC 52. iTerm2 ignores it until you turn on **Settings > General > Selection > Applications in terminal may access clipboard**, and macOS Terminal.app doesn't support it. Neither the `/copy` message nor the `sent N chars via OSC 52` notice confirms that the text arrived.
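
To check your terminal without involving Claude Code, you can send an OSC 52 sequence from a plain shell on the remote machine and then try pasting locally. This is a minimal sketch with a hypothetical `osc52` helper, assuming you're outside tmux; it isn't Claude Code's own implementation.

```bash
# Hypothetical helper: ask the terminal to put text on the clipboard via OSC 52.
# Format: ESC ] 52 ; c ; <base64 text> BEL, where "c" selects the clipboard.
osc52() {
  local encoded
  # Remove the line breaks that base64 adds to long output.
  encoded=$(printf '%s' "$1" | base64 | tr -d '\n')
  printf '\033]52;c;%s\a' "$encoded"
}

# Assumption: run outside tmux.
osc52 "osc52 test"
```

If pasting on your local machine gives `osc52 test`, the terminal acts on OSC 52. If the clipboard is unchanged, the sequence was most likely ignored.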

To get the text without OSC 52:

* Hold your terminal's native-selection key while you drag, then copy with your terminal's usual shortcut, such as `Cmd+C`. The key is `Fn` in Terminal.app and `Option` in iTerm2. [Keep native text selection](/docs/en/fullscreen#keep-native-text-selection) lists it for other terminals.
* Set [`CLAUDE_CODE_DISABLE_MOUSE=1`](/docs/en/env-vars) on the remote machine so your terminal handles selection for the whole session.

### Search and discovery issues

If the Search tool or `@file` mentions aren't finding files, the bundled `ripgrep` binary may not run on your system.

Install your platform's `ripgrep` package and tell Claude Code to use it instead:

> [tab] macOS
>
> ```bash theme={null}
> brew install ripgrep
> ```

> [tab] Ubuntu/Debian
>
> ```bash theme={null}
> sudo apt install ripgrep
> ```

> [tab] Alpine
>
> ```bash theme={null}
> apk add ripgrep
> ```
>
> `ripgrep` is in Alpine's community repository.

> [tab] Arch
>
> ```bash theme={null}
> pacman -S ripgrep
> ```

> [tab] Windows
>
> ```powershell theme={null}
> winget install BurntSushi.ripgrep.MSVC
> ```

Then set `USE_BUILTIN_RIPGREP` to `0`, either in your shell [environment](/docs/en/env-vars#set-variables-in-your-shell) or in the `env` block of your [`settings.json`](/docs/en/settings-reference#env):

```json
{
  "env": {
    "USE_BUILTIN_RIPGREP": "0"
  }
}
```
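
For the shell route, a minimal sketch for a Bash or Zsh profile sets the variable only when the system binary, `rg`, is on your `PATH`. The guard is a precaution added here, not something Claude Code requires.

```bash
# Switch to the system ripgrep only if it's installed (the guard is an added precaution).
if command -v rg >/dev/null 2>&1; then
  export USE_BUILTIN_RIPGREP=0
else
  echo "rg not found on PATH; keeping the bundled ripgrep" >&2
fi
```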

To confirm the switch took effect, run `claude doctor` in your terminal and check that the Search line shows the path of your system ripgrep instead of `OK (bundled)`.

### Slow or incomplete search results on WSL

On WSL, disk reads are slower when [working across file systems](https://learn.microsoft.com/en-us/windows/wsl/filesystems), so Claude Code searches may return fewer matches than expected.

**Solutions:**

1. **Submit more specific searches**: reduce the number of files searched by specifying directories or file types: "Search for JWT validation logic in the auth-service package" or "Find use of md5 hash in JS files".

2. **Move the project to the Linux filesystem**: if possible, keep your project on the Linux filesystem (`/home/`) rather than the Windows filesystem (`/mnt/c/`).

3. **Use native Windows instead**: consider running Claude Code natively on Windows instead of through WSL for better filesystem performance.
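
To see whether solution 2 applies, this sketch reports which filesystem the current directory is on. The `wsl_filesystem` helper is hypothetical, and it assumes WSL mounts Windows drives at the default location, `/mnt/` followed by the drive letter.

```bash
# Hypothetical helper: classify an absolute path under WSL.
# Assumption: Windows drives are mounted at /mnt/<drive letter>.
wsl_filesystem() {
  case "$1" in
    /mnt/[a-zA-Z] | /mnt/[a-zA-Z]/*) echo "windows" ;;
    *) echo "linux" ;;
  esac
}

# pwd -P resolves symlinks, so a link from /home into /mnt/c is still caught.
wsl_filesystem "$(pwd -P)"
```

If it prints `windows`, cloning or copying the project under `/home/` should avoid the cross-filesystem reads.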

## Get more help

If you're experiencing issues not covered here:

1. Run `/doctor` for a setup checkup and `/mcp` to check MCP server status
2. Use the `/feedback` command within Claude Code to report problems directly to Anthropic
3. Check the [GitHub repository](https://github.com/anthropics/claude-code) for known issues
4. Ask Claude directly about its capabilities and features

For account, billing, or subscription problems, contact Anthropic support instead. See [How to get support](https://support.claude.com/en/articles/9015913-how-to-get-support) for the steps and who can reach a human agent on each plan.