# Find bugs with ultrareview
Source: https://code.claude.com/docs/en/ultrareview

Run a deep, multi-agent code review in the cloud with /code-review ultra to find and verify bugs before you merge.

> [!NOTE]
>
> Ultrareview is a research preview feature. The feature, pricing, and availability may change based on feedback. The command is `/code-review ultra`. When ultrareview is available to your account, `/ultrareview` is an alias.

Ultrareview is a deep code review that runs as a [cloud session](/docs/en/claude-code-on-the-web) on Anthropic's infrastructure. When you run `/code-review ultra`, Claude Code launches a fleet of reviewer agents in a cloud sandbox to find bugs in your branch or pull request.

Compared to a local `/code-review`, ultrareview offers:

* **Higher signal**: every reported finding is independently reproduced and verified, so the results focus on real bugs rather than style suggestions
* **Broader coverage**: a larger fleet of reviewer agents explores the change in parallel, which surfaces issues that a local review can miss
* **No local resource use**: the review runs entirely in a cloud sandbox, so your terminal stays free for other work while it runs

## Requirements

Ultrareview requires authentication with a claude.ai account because it runs as a cloud session on Anthropic's infrastructure. To switch from an API key, unset `ANTHROPIC_API_KEY` or any other [credential that takes priority over a `/login` sign-in](/docs/en/authentication#authentication-precedence), restart Claude Code, then run `/login` with your claude.ai account.

Your plan, provider, and organization also affect whether you can run ultrareview:

* **Team and Enterprise plans**: you need Claude Code v2.1.321 or later, access to [cloud sessions](/docs/en/claude-code-on-the-web), and [usage credits turned on](#pricing-and-free-runs) for your organization. On an earlier version, `/code-review ultra` runs a local review in your session instead.
* **Amazon Bedrock, Google Cloud's Agent Platform, and Microsoft Foundry**: ultrareview isn't available, and `/code-review ultra` runs a local review in your session instead
* **Compliance settings**: you can't run ultrareview if your organization has enabled Zero Data Retention, has the [HIPAA configuration](/docs/en/hipaa-setup) applied to Claude Code and Cowork, or uses [customer-managed encryption keys](https://platform.claude.com/docs/en/manage-claude/cmek) (CMEK)
* **Self-hosted environments**: Claude Code refuses to start ultrareview while your organization has the [**Allow self-hosted environments** setting](/docs/en/self-hosted-environments#availability-and-limitations) turned on

You also need [feature-flag fetching](/docs/en/env-vars#features-that-need-feature-flag-fetching). Claude Code skips that fetch when you set an environment variable such as `CLAUDE_CODE_DISABLE_NONESSENTIAL_TRAFFIC`.
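
To catch the two environment variables named in this section before you start Claude Code, you could run a check like this minimal sketch. The function name `ultrareview_env_check` is hypothetical, it assumes an empty variable counts as unset, and it doesn't look for other credentials or at your plan and organization settings.

```bash theme={null}
# Hypothetical helper: report environment variables that can get in the way
# of ultrareview. Assumption: an empty variable counts as unset.
ultrareview_env_check() {
  found=0
  if [ -n "${ANTHROPIC_API_KEY:-}" ]; then
    echo "ANTHROPIC_API_KEY is set and takes priority over a /login sign-in"
    found=1
  fi
  if [ -n "${CLAUDE_CODE_DISABLE_NONESSENTIAL_TRAFFIC:-}" ]; then
    echo "CLAUDE_CODE_DISABLE_NONESSENTIAL_TRAFFIC is set and skips the feature-flag fetch"
    found=1
  fi
  # Return 0 when neither variable is set, 1 otherwise.
  return "$found"
}
```

For example, `ultrareview_env_check && claude` starts Claude Code only when neither variable is set.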

If you can't run ultrareview, run `/code-review` to review your changes locally.

## Run ultrareview from the CLI

To review the diff between your current branch and the default branch, including uncommitted and staged changes, run this command in any git repository:

```text theme={null}
/code-review ultra
```

For a branch review, Claude Code bundles the repository state and uploads it to a cloud sandbox under the rules for [uploading a local repository to a cloud session](/docs/en/claude-code-on-the-web#send-local-repositories-without-github). Those rules cover the size limits, the checkout requirements, and what happens to uncommitted changes in files named like credentials or keys, such as `.env` and `*.tfvars` files. When you [review a pull request](#review-a-pull-request), Claude Code uploads nothing from your machine.

In an interactive terminal session, Claude Code shows a confirmation dialog before launching, with the review scope and your remaining free runs or the estimated cost. For a branch review, the scope includes the file and line count. After you confirm, the review continues in the background while you keep using your session.

### Review against a different base

To compare against a base other than the default branch, pass the branch name. This example reviews your current branch against `develop` instead:

```text theme={null}
/code-review ultra develop
```

The base branch doesn't need to exist in your local clone; Claude Code fetches it from `origin`. If the name has a typo, Claude Code suggests the closest branch name in the error.

A commit ID or tag also works as the base. The review then covers the changes on your branch since that commit.
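
For example, to review everything since your most recent tag, you could look the tag up with git and build the command from it. This is a minimal sketch: the function name `review_since_last_tag` is hypothetical, and it assumes at least one tag is reachable from `HEAD`.

```bash theme={null}
# Hypothetical helper: print the command that reviews changes since the
# nearest tag. Assumption: a tag is reachable from HEAD.
review_since_last_tag() {
  # --abbrev=0 prints the tag name alone, without a commit suffix.
  tag=$(git describe --tags --abbrev=0) || return 1
  echo "/code-review ultra $tag"
}
```

Run `review_since_last_tag` in your shell and paste the line it prints into your Claude Code session.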

### Review a pull request

To review a pull request on `github.com` instead of a local branch, pass the PR number:

```text theme={null}
/code-review ultra 1234
```

The command also accepts `#1234`, `PR 1234`, and pasted PR URLs; a pasted URL must point to the repository in your current directory.

PR mode needs a repository on `github.com`. For a repository on a [GitHub Enterprise Server](/docs/en/github-enterprise-server) instance, run `/code-review ultra` without a PR number to review your local branch instead.
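
If you work across both kinds of host, the remote URL tells you which form to use. This sketch picks one under two assumptions: the function name `ultrareview_command` is hypothetical, and it recognizes only three common `github.com` URL shapes.

```bash theme={null}
# Hypothetical helper: choose PR mode or a branch review from a remote URL.
# Assumption: github.com remotes use one of the three URL shapes below.
ultrareview_command() {
  remote_url=$1
  pr_number=$2
  case $remote_url in
    https://github.com/* | git@github.com:* | ssh://git@github.com/*)
      # github.com: PR mode is available.
      echo "/code-review ultra $pr_number"
      ;;
    *)
      # Any other host: review the checked-out branch instead.
      echo "/code-review ultra"
      ;;
  esac
}
```

Call it as `ultrareview_command "$(git remote get-url origin)" 1234`. When it prints the form without a PR number, check out the branch you want reviewed first.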

In PR mode, the cloud sandbox clones the pull request from `github.com` instead of uploading your working tree. It uses the GitHub account connected to your Claude account, so that account needs read access to the repository.

Run [`/web-setup`](/docs/en/web-quickstart#connect-from-your-terminal) to connect your GitHub CLI login to your Claude account.
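
Because PR mode clones from `github.com`, your work has to be pushed and have an open pull request first. One way to get there is this minimal sketch, which assumes the GitHub CLI (`gh`) is installed and signed in and that your remote is named `origin`. The function name `open_draft_pr` is hypothetical.

```bash theme={null}
# Hypothetical helper: push the current branch, open a draft PR, and print
# the review command. Assumptions: gh is signed in, the remote is "origin".
open_draft_pr() {
  # Send git and gh output to stderr so stdout holds only the final command.
  git push -u origin HEAD >&2 || return 1
  # --fill takes the title and body from the branch's commits.
  gh pr create --draft --fill >&2 || return 1
  # With no argument, gh pr view uses the PR for the current branch.
  pr_number=$(gh pr view --json number --jq .number) || return 1
  echo "/code-review ultra $pr_number"
}
```

Commit your changes before running it, since uncommitted work isn't part of the pull request that the sandbox clones.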

### Post findings to the pull request

On Claude Code v2.1.227 or later, when you review a pull request on `github.com`, you can have Claude post the finished findings to the PR as a single plain comment from your own GitHub account. The comment isn't a review or an approval, and it ends with a "Generated by Claude Code" note. When you review a branch, Claude Code shows the findings in your session only.

`--no-post` is the default, so Claude Code posts only when you opt in for that run:

* **Interactive**: in the launch dialog, select **Run and post the findings to the PR as me**. If you add `--post` to the command, as in `/code-review ultra 1234 --post`, Claude Code preselects that choice and still asks before launching.
* **Non-interactive**: run the [`claude ultrareview` subcommand](#run-ultrareview-non-interactively) with `--post`. You consent to the post by running the subcommand with the flag, so Claude Code posts without asking. In a `claude -p '/code-review ultra'` run, Claude Code exits before the findings arrive, so it posts nothing; use the subcommand instead.

Claude Code doesn't post from your machine. It sends the review's session ID to the Anthropic API, which posts the review's stored findings as the comment through the GitHub account you've connected to Claude. Posting requires the same claude.ai sign-in as the review itself, and it isn't available on third-party providers or when you set [`CLAUDE_CODE_DISABLE_NONESSENTIAL_TRAFFIC`](/docs/en/env-vars).

In an interactive session, Claude Code starts the post when the findings arrive, so keep the session open until the review finishes. Claude Code keeps the posting choice only in that session. If the session ends before the review finishes, Claude Code posts nothing, even if you resume the conversation later.

When the post finishes, Claude tells you the outcome:

* **Posted**: Claude gives you a link to the comment.
* **Already posted**: an earlier post of the same review already put the comment on the PR, so Claude links you to the pull request instead of posting again.
* **Failed**: Claude tells you why, and the findings stay in your terminal so you can post them by hand.

### Pass a request in plain words

You can also describe what you're working on in plain words:

```text theme={null}
/code-review ultra check my auth changes
```

The review still covers your current branch, the same scope as running with no argument. Claude keeps your text as a note, shown in the launch dialog, and relates the findings to it when they arrive.

Claude Code treats your text as a note only when it has more than one word and isn't a branch name or PR reference. It reads a single word as a branch name or PR reference, so a mistyped branch name gets the closest-branch error from [Review against a different base](#review-against-a-different-base) instead of launching with a note. If your text combines a PR reference with other words, such as `check PR 123 again`, Claude Code doesn't launch the review. It asks you to rerun with the PR number alone to review that PR, or without the reference to review your current branch.
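
These rules can be modeled as an ordered series of checks. The following sketch is an illustration, not Claude Code's actual parser: the function name `classify_argument`, its output labels, and the regular expressions are the sketch's own.

```bash theme={null}
# Hypothetical model of how the argument is read; not the real parser.
classify_argument() {
  # Patterns for a PR number, "#1234", "PR 1234", and a pasted PR URL.
  marked='[0-9]+|#[0-9]+|PR [0-9]+|https://github\.com/[^ ]+/pull/[0-9]+'
  if [ -z "$1" ]; then
    echo "current branch"
  elif printf '%s\n' "$1" | grep -Eq "^(${marked})\$"; then
    # The whole argument is a PR reference.
    echo "pull request"
  elif ! printf '%s\n' "$1" | grep -q ' '; then
    # Any other single word is read as a base to compare against.
    echo "base"
  elif printf '%s\n' "$1" | grep -Eq "(^| )(${marked})( |\$)"; then
    # A PR reference mixed with other words doesn't launch.
    echo "refused"
  else
    echo "note"
  fi
}

classify_argument "develop"                # prints "base"
classify_argument "check PR 123 again"     # prints "refused"
classify_argument "check my auth changes"  # prints "note"
```

The order matters: `PR 1234` has two words, so the PR check has to run before the note case.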

> [!TIP]
>
> If your repository is too large to bundle, Claude Code prompts you to use PR mode instead. For a repository on `github.com`, push your branch and open a draft PR, then run `/code-review ultra <PR-number>`.

### Diff limits and fallbacks

Ultrareview checks the diff before any review work runs and tells you when it can't review it as-is:

* **Diff too large**: a branch review can include up to 500 changed files and 8,000 changed lines by default. The exact values can change, and the [refusal](/docs/en/errors#diff-is-too-large-for-ultrareview) names the ones in effect, the size of your diff, and the files with the most changed lines. Claude Code refuses a too-large pull request the same way, naming its file and line counts but not the per-file breakdown
* **Nothing to review**: when the diff against the base is empty, ultrareview refuses. It names the branch or commit it compared against and says why the diff is empty, for example because you're on the base branch with nothing uncommitted, or because every commit on your branch is already part of the base. It also suggests a fix for that case, such as switching to the branch with your work, staging or committing local edits, or passing a different base
* **First commit**: a repository's first commit has nothing earlier to compare with, so ultrareview reviews every file in it after you confirm in the launch dialog. If you have untracked files, it refuses instead and tells you to `git add` the ones you want reviewed. The same size limits apply.

  A first commit is reviewed whole only after that confirmation, so the `claude ultrareview` subcommand and `claude -p` refuse it and point you to an interactive session instead. Requires Claude Code v2.1.277 or later
* **No merge base**: when your branch shares no history with the base branch, or the repository has no base branch to compare with, ultrareview reviews every tracked file in the repository instead. The fallback requires a full clone and applies the same size limits. It launches only when you confirm in the launch dialog or run the `claude ultrareview` subcommand yourself. When neither happens, as in a `claude -p` run, ultrareview refuses, says the review would cover every file, and points you to an interactive session.

  On a checkout with no branches or other refs, such as a detached HEAD created by checking out `FETCH_HEAD` after fetching a URL, Claude Code [refuses the review](/docs/en/errors#your-checkout-has-no-branches) and suggests creating a branch first
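
To estimate whether a branch fits the default size limits before you launch, you could total the output of `git diff --numstat`. This is a rough sketch: the function name `check_diff_size` is hypothetical, and it assumes changed lines means added plus deleted lines, which may differ from how ultrareview counts them.

```bash theme={null}
# Hypothetical helper: read `git diff --numstat` output on stdin and compare
# it with the default limits. Assumption: changed lines = added + deleted.
check_diff_size() {
  awk -v max_files=500 -v max_lines=8000 '
    # Binary files show "-" in both columns, which awk adds as 0.
    { files += 1; lines += $1 + $2 }
    END {
      verdict = (files > max_files || lines > max_lines) ? "over" : "within"
      printf "%d files, %d lines: %s the default limits\n", files, lines, verdict
    }'
}
```

Assuming your default branch is `origin/main`, run `git diff --numstat "$(git merge-base origin/main HEAD)" | check_diff_size`. Diffing the working tree against the merge base includes committed, staged, and unstaged changes to tracked files, but not untracked files.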

## Pricing and free runs

Ultrareview is a premium feature that bills against usage credits rather than your plan's included usage.

| Plan | Included free runs | After free runs |
| - | - | - |
| Pro | 3 free runs | billed as [usage credits](https://support.claude.com/en/articles/12429409-extra-usage-for-paid-claude-plans) |
| Max | 3 free runs | billed as [usage credits](https://support.claude.com/en/articles/12429409-extra-usage-for-paid-claude-plans) |
| Ultra | 3 free runs | billed as [usage credits](https://support.claude.com/en/articles/12429409-extra-usage-for-paid-claude-plans) |
| Team and Enterprise | none | billed to your organization |

* **Free runs**: the three free runs on the Pro, Max, and Ultra plans are a one-time allotment per account and don't refresh.
* **Cost per review**: after any free runs, typically \$5 to \$25 depending on the size of the change, matching the estimate the launch dialog shows.
* **When a run counts**: once the cloud session starts. A review you stop early or that fails to complete still uses a free run; a paid review bills only for the portion that ran.
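
As a rough budgeting aid, you can subtract your remaining free runs and multiply by the typical range. This sketch assumes every paid review runs to completion and falls within \$5 to \$25; the function name `estimate_cost` is hypothetical.

```bash theme={null}
# Hypothetical helper: estimate_cost <planned reviews> <free runs left>
# Assumption: each paid review completes and costs between $5 and $25.
estimate_cost() {
  paid=$(( $1 - $2 ))
  # Leftover free runs never make the count negative.
  if [ "$paid" -lt 0 ]; then paid=0; fi
  printf '%d paid reviews: $%d to $%d\n' "$paid" $(( paid * 5 )) $(( paid * 25 ))
}

estimate_cost 10 3  # prints "7 paid reviews: $35 to $175"
```

On Team and Enterprise plans, pass `0` for the free runs.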

Outside the free runs, ultrareview always bills as usage credits, so Claude Code blocks the launch of a paid review unless your account or organization has usage credits turned on. If you can manage billing for your account, Claude Code links you to the billing settings where you can turn them on.

You can also run `/usage-credits` to check or change your usage-credits setting.

Claude Code asks you to confirm usage-credits billing once per conversation: when you start a new conversation, for example with `/clear`, Claude Code shows the confirmation again for the next paid review.

## Track a running review

A review typically takes 5 to 15 minutes. The review runs as a background task, so you can keep working in your session or start other commands. If you chose to [post the findings to the pull request](#post-findings-to-the-pull-request), keep the session open until the review finishes; if the session ends first, Claude Code posts nothing.

Use `/tasks` to see running and completed reviews, open the detail view for a review, or stop a review that is in progress. If you stop a review, Claude Code archives the cloud session and doesn't return partial findings.

Claude can also tell you that a review was stopped or that its session wasn't found:

* If the review's cloud session is stopped or [archived](/docs/en/claude-code-on-the-web#archive-sessions) on claude.ai before the review finishes, Claude tells you it was stopped.
* If the review's cloud session was deleted, or you've signed in to a different Claude account or organization since launching it, Claude tells you the session wasn't found.
* If you switched accounts, the review may still finish under the account that started it. If the review is still running, sign back in as that account and resume the conversation with `claude --resume` to re-attach it.

When the review finishes, Claude Code shows the verified findings as a notification in your session. Each finding includes the file location and an explanation of the issue so you can ask Claude to fix it directly.

## Run ultrareview non-interactively

Use the `claude ultrareview` subcommand to start an ultrareview from CI or a script without an interactive session. The subcommand launches the same review as `/code-review ultra`, blocks until the remote review finishes, and prints the findings to stdout. If the run exits with `Error: Workspace not trusted`, see [Trust the folder before the review runs](#trust-the-folder-before-the-review-runs).

```bash theme={null}
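claude ultrareview              # current branch against the default branch
claude ultrareview 1234         # pull request 1234 on github.com
claude ultrareview origin/main  # current branch against origin/main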
```

Without arguments, the subcommand reviews the diff between your current branch and the default branch, with the same [whole-repository fallback](#diff-limits-and-fallbacks) as `/code-review ultra` when no merge base exists. Pass a PR number to [review a pull request on `github.com`](#review-a-pull-request), or a base branch to review against it; [base-branch handling](#review-against-a-different-base) matches the interactive command.

Running the subcommand yourself counts as consent to the whole-repository fallback and to the billing and terms prompt, so the run doesn't stop to confirm them. When Claude runs the subcommand for you instead, for example through the Bash tool, Claude Code refuses the whole-repository review.

> [!NOTE]
>
> Where [ultrareview is available](#requirements), `claude -p '/code-review ultra'` doesn't get you the findings, so use `claude ultrareview` in scripts. With `claude -p`, Claude Code launches the cloud review and exits without waiting for it. When the review would bill usage credits, the `-p` run can stop without launching it.

| Flag | Description |
| - | - |
| `--json` | Print the raw `bugs.json` payload instead of the formatted findings |
| `--timeout <minutes>` | Maximum minutes to wait for the review to finish. Defaults to 45 |
| `--post` | [Post the finished findings](#post-findings-to-the-pull-request) to the pull request as one plain comment from your GitHub account. Works on `github.com` pull request targets; on other targets, Claude Code ignores the flag and says so. Requires Claude Code v2.1.227 or later |
| `--no-post` | Don't post the findings. This is the default, and if you pass both flags, Claude Code doesn't post. Requires Claude Code v2.1.227 or later |
| `--trust-workspace` | [Trust the current folder](#trust-the-folder-before-the-review-runs) for this run only, without asking, so a script or CI job can review a checkout you haven't trusted. Takes no value: put a PR number or base branch before it. Requires Claude Code v2.1.309 or later |

`claude ultrareview` writes its progress messages to stderr so stdout stays parseable.
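
That split lets a script capture the payload and the progress messages separately. In this minimal sketch, the function name `save_findings`, the output directory, and the `progress.log` file name are hypothetical.

```bash theme={null}
# Hypothetical helper: save_findings <PR number or base branch> <output dir>
save_findings() {
  target=$1
  out_dir=$2
  mkdir -p "$out_dir" || return 1
  # stdout carries the JSON payload; stderr carries the progress messages.
  # The function returns the exit code of claude ultrareview.
  claude ultrareview "$target" --json \
    > "$out_dir/bugs.json" \
    2> "$out_dir/progress.log"
}
```

Call it as `save_findings 1234 review-output`. With output sent to a file, the subcommand can't ask you to trust the folder, so trust it beforehand or add `--trust-workspace`.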

Running `claude ultrareview` requires the same authentication and usage-credits configuration as `/code-review ultra`.

The subcommand exits with one of three codes:

* **0**: the review completed, with or without findings
* **1**: the review failed to launch or was stopped before it finished, the cloud session errored, or the timeout elapsed. The code is also 1 when the [folder isn't trusted](#trust-the-folder-before-the-review-runs), including when you answer `n`, press Enter, or press Ctrl-C at the trust question.
* **130**: you pressed Ctrl-C while the subcommand was launching the review, waiting for the findings, or sending the `--post` comment, rather than at the trust question

If the subcommand exits before the findings arrive, they never reach your terminal. The review may still be running in the cloud. Running the subcommand again starts a new review rather than resuming that one, and the new review [uses a free run or bills as usage credits](#pricing-and-free-runs).
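
A wrapper script can branch on these exit codes. This is a minimal sketch; the function name `run_review` and its messages are hypothetical.

```bash theme={null}
# Hypothetical wrapper: pass arguments through and explain the exit code.
run_review() {
  code=0
  # Capture the exit code without tripping `set -e`.
  claude ultrareview "$@" || code=$?
  case $code in
    0) echo "Review completed; read the findings before merging" >&2 ;;
    1) echo "Review did not complete; see the messages on stderr" >&2 ;;
    130) echo "Interrupted; the review may still be running in the cloud" >&2 ;;
    *) echo "Unexpected exit code $code" >&2 ;;
  esac
  # Hand the original exit code back to the caller.
  return "$code"
}
```

The wrapper deliberately doesn't retry, because each rerun starts a new review. It also doesn't treat exit code 0 as a clean result, since a completed review can still have findings.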

With `--post`, the subcommand starts the post right after it prints the findings, then prints the link to stderr.

* If the run fails, is stopped, or times out, the subcommand posts nothing.
* If the review completes but the comment isn't posted, Claude Code prints the reason to stderr, and the findings stay on stdout so you can post them by hand.
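
To keep a copy you can post by hand, save stdout to a file and leave stderr on the terminal. This sketch assumes the folder is already trusted and the GitHub CLI (`gh`) is signed in; both function names are hypothetical.

```bash theme={null}
# Hypothetical helper: review_and_post <PR number> <findings file>
# Assumption: the folder is already trusted, since stdout goes to a file.
review_and_post() {
  # stderr is left alone so the link or the failure reason stays visible.
  claude ultrareview "$1" --post > "$2"
}

# Hypothetical helper: post_by_hand <PR number> <findings file>
# Assumption: gh is signed in and can comment on the pull request.
post_by_hand() {
  gh pr comment "$1" --body-file "$2"
}
```

Run `review_and_post 1234 findings.txt` first. Use `post_by_hand 1234 findings.txt` only when stderr says the comment wasn't posted, so the pull request doesn't get the findings twice.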

For automatic reviews on GitHub pull requests, [Code Review](/docs/en/code-review) integrates with your repository directly and posts findings as inline PR comments without a CLI step.

### Trust the folder before the review runs

When `claude ultrareview` asks `Trust <folder>? [y/N]`, answer `y` to [trust the folder](/docs/en/permissions#project-allow-rules-and-workspace-trust). Trust it only if you trust its code, because git and Claude Code can then run programs named in its git configuration and project settings.

When the subcommand can't ask you, such as in a CI job or with output sent to a file, it exits with [`Error: Workspace not trusted`](/docs/en/errors#workspace-not-trusted-when-running-claude-ultrareview). Append `--trust-workspace` to trust the folder for that run:

```bash theme={null}
claude ultrareview 1234 --trust-workspace
```

To review an untrusted pull request, run `claude ultrareview <PR-number> --trust-workspace` from a branch you trust. The PR is [cloned in the cloud](#review-a-pull-request), so you don't need its branch locally.
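
A script can guard against running from the wrong checkout by checking the branch first. This minimal sketch assumes `main` is the branch you trust unless you name another; the function name `review_untrusted_pr` is hypothetical.

```bash theme={null}
# Hypothetical helper: review_untrusted_pr <PR number> [trusted branch]
review_untrusted_pr() {
  pr_number=$1
  trusted_branch=${2:-main}  # Assumption: main is the branch you trust.
  # Prints nothing on a detached HEAD, which then fails the check below.
  current=$(git branch --show-current) || return 1
  if [ "$current" != "$trusted_branch" ]; then
    echo "Switch to $trusted_branch before trusting this folder" >&2
    return 1
  fi
  # The PR number goes before --trust-workspace, which takes no value.
  claude ultrareview "$pr_number" --trust-workspace
}
```

The check compares only the branch name, so it catches a mistaken checkout but doesn't verify the branch's contents or the folder's git configuration.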

## How ultrareview compares to /code-review

Both reviews examine code, but you use them at different stages of your workflow.

| | `/code-review` | `/code-review ultra` |
| - | - | - |
| Target | your working diff, a pull request, a branch, or a path | your working diff or a pull request |
| Runs | locally in your session | in a cloud sandbox |
| Depth | scales with the effort argument | multi-agent fleet with independent verification |
| Duration | seconds to a few minutes | roughly 5 to 15 minutes |
| Cost | counts toward normal usage | roughly \$5 to \$25 per review after any free runs |
| Best for | quick feedback while iterating | pre-merge confidence on substantial changes |

Use `/code-review` for fast feedback as you work, or pass it a PR number to review a teammate's pull request before approving it. Use `/code-review ultra` before merging a substantial change, when you want a deeper pass that catches issues a local review might miss.

## Related resources

* [Use Claude Code in the cloud](/docs/en/claude-code-on-the-web): learn how cloud sessions and cloud sandboxes work
* [Manage costs effectively](/docs/en/costs): track usage and set spending limits