# Use Claude Code in VS Code
Source: https://code.claude.com/docs/en/vs-code

Install the Claude Code extension for VS Code or Cursor, sign in, and have your first conversation with Claude in a chat panel beside your files.

The Claude Code extension adds a chat panel to VS Code, next to the files you're working on. Claude can read, create, and edit files in your project and run commands, whether you're writing code, documentation, or notes. You can review its plans and edits in the editor.

The extension is the recommended way to use Claude Code in VS Code, and you can also install it in Cursor and other editors built on VS Code.

The other VS Code extension pages cover these topics:

* [Use the VS Code extension](/docs/en/vs-code-guide)
  * [Parts of the VS Code extension](/docs/en/vs-code-guide#other-ways-to-open-claude-code)
  * [Chat with Claude](/docs/en/vs-code-guide#use-the-chat-panel)
  * [Attach files, switch models, and run commands](/docs/en/vs-code-guide#use-the-prompt-box)
  * [Add context to a prompt](/docs/en/vs-code-guide#add-context-to-a-prompt)
  * [Keep your selection and open file out of your messages](/docs/en/vs-code-guide#keep-your-selection-and-open-file-out-of-your-messages)
  * [Let Claude read your terminal commands and open tabs](/docs/en/vs-code-guide#let-claude-read-your-terminal-commands-and-open-tabs)
  * [Have Claude ask first, or turn off terminal and tab access](/docs/en/vs-code-guide#control-access-to-your-terminal-and-tabs)
  * [Queue a message while Claude works](/docs/en/vs-code-guide#queue-a-message-while-claude-works)
  * [Change the model and effort level](/docs/en/vs-code-guide#change-the-model-and-effort-level)
  * [Work with Claude's responses](/docs/en/vs-code-guide#work-with-responses)
  * [View diagrams in responses](/docs/en/vs-code-guide#mermaid-diagrams-in-responses)
  * [Check context usage and the prompt cache](/docs/en/vs-code-guide#prompt-box-indicators)
  * [Control and review edits](/docs/en/vs-code-guide#review-and-undo-edits)
  * [Switch permission modes](/docs/en/vs-code-guide#switch-permission-modes)
  * [Review a plan before Claude starts](/docs/en/vs-code-guide#review-a-plan)
  * [Review a proposed edit](/docs/en/vs-code-guide#review-a-proposed-edit)
  * [Review changes after Claude edits](/docs/en/vs-code-guide#review-a-sessions-changes)
  * [Rewind with checkpoints](/docs/en/vs-code-guide#rewind-with-checkpoints)
  * [Commit changes and open a pull request](/docs/en/vs-code-guide#commit-changes-and-open-a-pull-request)
  * [Edit Jupyter notebooks](/docs/en/vs-code-guide#work-with-jupyter-notebooks)
  * [Manage sessions and background tasks](/docs/en/vs-code-guide#manage-sessions)
  * [Resume past conversations](/docs/en/vs-code-guide#resume-past-conversations)
  * [Find a missing session](/docs/en/vs-code-guide#find-a-missing-session)
  * [Resume cloud sessions from claude.ai](/docs/en/vs-code-guide#resume-cloud-sessions-from-claude-ai)
  * [Run multiple conversations](/docs/en/vs-code-guide#run-multiple-conversations)
  * [Check on subagents and background tasks](/docs/en/vs-code-guide#monitor-background-processes)
  * [Move a running command or subagent to the background](/docs/en/vs-code-guide#move-a-running-command-or-subagent-to-the-background)
  * [Rename, archive, or delete a session](/docs/en/vs-code-guide#archive-or-restore-a-session)
  * [Organize sessions into groups](/docs/en/vs-code-guide#organize-sessions-into-groups)
  * [Filter the sessions list](/docs/en/vs-code-guide#filter-the-sessions-list)
  * [Continue conversations after a reload](/docs/en/vs-code-guide#continue-conversations-after-a-reload)
  * [Connect MCP servers, plugins, and Chrome](/docs/en/vs-code-guide#connect-mcp-servers-plugins-and-chrome)
  * [Connect to external tools with MCP](/docs/en/vs-code-guide#connect-to-external-tools-with-mcp)
  * [Manage plugins](/docs/en/vs-code-guide#manage-plugins)
  * [Automate browser tasks with Chrome](/docs/en/vs-code-guide#automate-browser-tasks-with-chrome)
* [VS Code extension settings and shortcuts](/docs/en/vs-code-settings)
  * [Change common settings](/docs/en/vs-code-settings#change-common-settings)
  * [Turn the New Look setting on or off](/docs/en/vs-code-settings#turn-the-new-look-on-or-off)
  * [Controls that depend on the New Look setting](/docs/en/vs-code-settings#differences-with-new-look-off)
  * [Choose where the chat panel opens](/docs/en/vs-code-settings#choose-where-claude-lives)
  * [Change the chat panel's font](/docs/en/vs-code-settings#change-the-font)
  * [Keep selections in excluded or gitignored files out of your messages](/docs/en/vs-code-settings#selected-text-from-excluded-or-ignored-files)
  * [Use or turn off suggested prompts](/docs/en/vs-code-settings#use-or-turn-off-suggested-prompts)
  * [VS Code extension settings](/docs/en/vs-code-settings#extension-settings)
  * [Permission and context settings](/docs/en/vs-code-settings#permission-and-context-settings)
  * [Appearance settings](/docs/en/vs-code-settings#appearance-settings)
  * [Keyboard and session settings](/docs/en/vs-code-settings#keyboard-and-session-settings)
  * [Startup settings](/docs/en/vs-code-settings#startup-settings)
  * [Use the prompt box's command menu](/docs/en/vs-code-settings#command-menu)
  * [VS Code commands and shortcuts](/docs/en/vs-code-settings#vs-code-commands-and-shortcuts)
  * [Commands to open and navigate Claude Code](/docs/en/vs-code-settings#commands-to-open-and-navigate-claude-code)
  * [Commands for prompts and edits](/docs/en/vs-code-settings#commands-for-prompts-and-edits)
  * [Commands for sessions, logs, and sign-out](/docs/en/vs-code-settings#commands-for-sessions-logs-and-sign-out)
  * [Use a screen reader](/docs/en/vs-code-settings#use-a-screen-reader)
  * [Move through a conversation with a screen reader](/docs/en/vs-code-settings#move-through-a-conversation-with-a-screen-reader)
  * [Use the keyboard to change where an approval is saved](/docs/en/vs-code-settings#change-where-a-permission-approval-is-saved)
  * [Connect the Claude Code CLI, scripts, and links to VS Code](/docs/en/vs-code-settings#use-the-cli-and-launch-links)
  * [VS Code extension vs. Claude Code CLI](/docs/en/vs-code-settings#vs-code-extension-vs-claude-code-cli)
  * [Run the Claude Code CLI with VS Code](/docs/en/vs-code-settings#run-cli-in-vs-code)
  * [Continue a chat panel conversation in the CLI](/docs/en/vs-code-settings#continue-a-conversation-in-the-cli)
  * [Switch to terminal mode](/docs/en/vs-code-settings#switch-to-terminal-mode)
  * [How the Claude Code CLI connects to VS Code](/docs/en/vs-code-settings#the-built-in-ide-mcp-server)
  * [Editor context the CLI sends](/docs/en/vs-code-settings#editor-context-the-cli-sends)
  * [Connection security for the IDE MCP server](/docs/en/vs-code-settings#ide-server-connection-security)
  * [Tools on the IDE MCP server](/docs/en/vs-code-settings#ide-server-tools)
  * [Match the VS Code diagnostics tools in hooks and permission rules](/docs/en/vs-code-settings#cover-diagnostics-in-hooks-and-permission-rules)
  * [Confirm Jupyter notebook cell runs](/docs/en/vs-code-settings#confirm-notebook-cell-runs)
  * [Open a Claude Code tab from other tools](/docs/en/vs-code-settings#launch-a-vs-code-tab-from-other-tools)
  * [Share a plugin install link](/docs/en/vs-code-settings#share-a-plugin-install-link)
  * [Disable or uninstall the VS Code extension](/docs/en/vs-code-settings#uninstall-the-extension)
* [Troubleshoot the VS Code extension](/docs/en/vs-code-troubleshooting)
  * [Look up an error message](/docs/en/vs-code-troubleshooting#fix-common-issues)
  * [A button or command is missing](/docs/en/vs-code-troubleshooting#a-button-or-command-is-missing)
  * [Fix install, startup, and sign-in problems](/docs/en/vs-code-troubleshooting#fix-startup-and-sign-in-problems)
  * [You can't install the VS Code extension](/docs/en/vs-code-troubleshooting#extension-wont-install)
  * [Claude icon not visible](/docs/en/vs-code-troubleshooting#spark-icon-not-visible)
  * [The chat panel is blank or couldn't load](/docs/en/vs-code-troubleshooting#the-chat-panel-is-blank-or-couldn%E2%80%99t-load)
  * [The chat panel asks you to sign in](/docs/en/vs-code-troubleshooting#the-panel-asks-you-to-sign-in)
  * [Claude doesn't respond](/docs/en/vs-code-troubleshooting#claude-code-never-responds)
  * [Fix session problems](/docs/en/vs-code-troubleshooting#fix-session-problems)
  * [A conversation is still open somewhere else](/docs/en/vs-code-troubleshooting#the-conversation-is-still-open-somewhere-else)
  * [A resumed conversation is blank at first](/docs/en/vs-code-troubleshooting#a-resumed-conversation-is-blank-at-first)
  * [A conversation freezes or was not reopened](/docs/en/vs-code-troubleshooting#a-conversation-was-not-reopened)
  * [Plan mode is off after you resume](/docs/en/vs-code-troubleshooting#plan-mode-is-off-after-you-resume)
  * [Run in background is missing under a subagent](/docs/en/vs-code-troubleshooting#the-run-in-background-action-is-missing-under-a-subagent)
  * [Claude can't see your terminal commands or open tabs](/docs/en/vs-code-troubleshooting#troubleshoot-access-to-your-terminal-and-tabs)
  * [Fix keyboard shortcuts](/docs/en/vs-code-troubleshooting#fix-keyboard-shortcuts)
  * [Cmd+Esc does nothing on macOS](/docs/en/vs-code-troubleshooting#cmd-esc-does-nothing-on-macos)
  * [Ctrl+J adds a new line in the prompt box](/docs/en/vs-code-troubleshooting#ctrl-j-adds-a-new-line-in-the-prompt-box)
  * [Dictation or the Cloud tab fails behind a TLS-inspecting proxy](/docs/en/vs-code-troubleshooting#dictation-or-the-web-tab-fails-behind-a-tls-inspecting-proxy)
  * [Math in a response shows as code instead of an equation](/docs/en/vs-code-troubleshooting#a-formula-shows-as-raw-latex)
  * [VS Code extension returns after an uninstall](/docs/en/vs-code-troubleshooting#an-uninstalled-extension-comes-back)
  * [Remove data after you uninstall the VS Code extension](/docs/en/vs-code-troubleshooting#remove-leftover-data)
  * [Report a problem](/docs/en/vs-code-troubleshooting#report-a-problem)
  * [Feedback is turned off](/docs/en/vs-code-troubleshooting#feedback-is-turned-off)

## Install the VS Code extension

To install the Claude Code extension for VS Code, select your editor, then click **Install** on the page that opens:

* [Install for VS Code](vscode:extension/anthropic.claude-code)
* [Install for Cursor](cursor:extension/anthropic.claude-code)

You can also search for "Claude Code" in your editor's Extensions view, or get it from [Open VSX](https://open-vsx.org/extension/Anthropic/claude-code) for other editors built on VS Code.
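
If you script your editor setup, you can install the extension with VS Code's `--install-extension` flag instead. The following is a minimal sketch, assuming the `code` launcher is on your `PATH`. The extension ID comes from the install links on this page, and the function names are hypothetical.

```python
import shutil
import subprocess

# The ID used in the vscode: and cursor: install links.
EXTENSION_ID = "anthropic.claude-code"


def install_command(editor_cli: str) -> list[str]:
    """Hypothetical helper: build the install command for an editor launcher."""
    return [editor_cli, "--install-extension", EXTENSION_ID]


def install_extension(editor_cli: str = "code") -> bool:
    """Hypothetical helper: install the extension, or return False if the
    launcher isn't found."""
    # Assumption: the editor's command-line launcher is on PATH.
    launcher = shutil.which(editor_cli)
    if launcher is None:
        return False
    # check=True raises CalledProcessError if the launcher exits with an error.
    subprocess.run(install_command(launcher), check=True)
    return True
```

Call `install_extension()` for VS Code. For another editor built on VS Code, pass its launcher name, after checking that it accepts the same flag.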

> [!NOTE]
>
> Extension marketplaces are third-party software, which Anthropic doesn't endorse, maintain, or audit. Anthropic submits extensions for publication to the Visual Studio Marketplace and Open VSX Registry.

After you install the extension, [open Claude Code and sign in](#get-started).

### Prerequisites

To use the VS Code extension, you need the following:

* VS Code 1.94.0 or later
* A [Claude plan](https://claude.com/pricing) that includes Claude Code, or a [Claude Console](https://platform.claude.com/) account if you pay for API usage

If your organization provides Claude through Amazon Bedrock, Google Cloud, Microsoft Foundry, or its own gateway, see [Sign in and check usage](#sign-in-and-check-usage).
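
To check the VS Code version requirement from a script, you can parse the output of `code --version`, which prints the version number on its first line. This sketch assumes the `code` launcher is on your `PATH`, and the function names are hypothetical.

```python
import shutil
import subprocess
from typing import Optional

# The minimum version listed in the prerequisites.
MIN_VSCODE = (1, 94, 0)


def parse_version(output: str) -> tuple[int, ...]:
    """Hypothetical helper: read the version from `code --version` output."""
    first_line = output.strip().splitlines()[0]
    # Drop a suffix such as "-insider" before splitting into numbers.
    core = first_line.split("-")[0]
    return tuple(int(part) for part in core.split("."))


def meets_minimum(output: str) -> bool:
    """Hypothetical helper: True if the version is 1.94.0 or later."""
    return parse_version(output) >= MIN_VSCODE


def check_installed_vscode() -> Optional[bool]:
    """Hypothetical helper: check the local install, or return None if the
    launcher isn't found."""
    # Assumption: the `code` launcher is on PATH.
    launcher = shutil.which("code")
    if launcher is None:
        return None
    result = subprocess.run(
        [launcher, "--version"], capture_output=True, text=True, check=True
    )
    return meets_minimum(result.stdout)
```

The sketch compares tuples of integers because a plain string comparison would sort `1.100.0` before `1.94.0`.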

## Start your first conversation

The VS Code extension includes its own copy of Claude Code for the chat panel, so after you install it, you only need to sign in.

> [!TIP]
>
> For a guided tour inside VS Code, open the Command Palette with `Cmd+Shift+P` (Mac) or `Ctrl+Shift+P` (Windows/Linux) and run **Claude Code: Open Walkthrough**.

With a project open in VS Code, follow these steps to ask Claude a question and have it make an edit:

**1. Open the chat panel**

Open any file, then click the Claude icon, an orange starburst, at the top right of the editor. If it's missing, see [Claude icon not visible](/docs/en/vs-code-troubleshooting#spark-icon-not-visible).

![Top of the VS Code editor with a file open and the Claude icon outlined at the top right](https://mintcdn.com/claude-code/ixJJjRL6jU0loJl0/images/vs-code-editor-icon.png?fit=max\&auto=format\&n=ixJJjRL6jU0loJl0\&q=85\&s=d06871283abe8fab813f7a5774b25be6)

**2. Sign in**

If the chat panel shows a sign-in screen, click **Claude.ai subscription** for a Claude plan, or [**Anthropic Console**](#sign-in-with-an-anthropic-account) if you pay for API usage. Finish signing in from your browser.

**3. Ask a question**

Type a question in the [prompt box](/docs/en/vs-code-guide#use-the-prompt-box) at the bottom of the chat panel and press `Enter`. By default, Claude sees which file you have open and the text you select, and it can search and read the rest of your project to answer.

**4. Ask for an edit**

Ask Claude to fix any typos in the open file. On v2.1.283 or later, conversations start in [auto mode](/docs/en/permission-modes#which-mode-a-session-starts-in) by default, so Claude makes the edit without asking. To approve each edit first, [switch to Manual mode](/docs/en/vs-code-guide#switch-permission-modes).

This screenshot shows a conversation in the chat panel, beside an open file:

![VS Code editor with the chat panel open on the right side, showing a conversation with Claude](https://mintcdn.com/claude-code/hNjiHY9k1nEaBylM/images/vs-code-extension-interface.jpg?fit=max\&auto=format\&n=hNjiHY9k1nEaBylM\&q=85\&s=e9b6a7518c4c29f0bb86a233cc358ca8)

> [!NOTE]
>
> The screenshots show the default design for first-time installs in desktop VS Code as of v2.1.339. If your chat panel looks different, turn on the [**New Look** setting](/docs/en/vs-code-settings#turn-the-new-look-on-or-off).

## VS Code extension features

After your first conversation, explore the main features of the VS Code extension:

* **[Chat with Claude](/docs/en/vs-code-guide#use-the-chat-panel)**: point Claude at files, switch models, and work with its responses.
* **[Control and review edits](/docs/en/vs-code-guide#review-and-undo-edits)**: approve each edit, review a plan first, or undo changes.
* **[Manage sessions and background tasks](/docs/en/vs-code-guide#manage-sessions)**: run conversations side by side and resume past ones.
* **[Connect other tools](/docs/en/vs-code-guide#connect-mcp-servers-plugins-and-chrome)**: add [MCP servers](/docs/en/mcp) and [plugins](/docs/en/plugins/overview), or let Claude use Chrome.
* **[Sign in and check usage](#sign-in-and-check-usage)**: switch accounts, use a provider, and see your usage.

## Sign in and check usage

You can use the VS Code extension with a claude.ai subscription, a Claude Console account, a [third-party provider](#use-third-party-providers), or your organization's [Claude apps gateway](#sign-in-to-a-claude-apps-gateway).

### Sign in with an Anthropic account

To sign in, click the button for your account on the chat panel's sign-in screen, then finish in your browser:

* **Claude.ai subscription**: use a Pro, Max, Ultra, Team, or Enterprise plan
* **Anthropic Console**: use a Claude Console account and pay for API usage. When you sign in, Claude Code creates an API key in your Console organization.
* **Anthropic Console (no API key)**: if you see this button, you can pay for API usage [without creating an API key](/docs/en/authentication#sign-in-without-an-api-key)

If your browser doesn't open, go to the URL shown in the chat panel and sign in there. Back in VS Code, paste the authorization code you receive and click **Continue**.

### Switch accounts or sign out

The VS Code extension and the [Claude Code CLI](/docs/en/vs-code-settings#vs-code-extension-vs-claude-code-cli) share one [saved login](/docs/en/authentication#credential-management). To see or change which account you're using, type `/` in the [prompt box](/docs/en/vs-code-guide#use-the-prompt-box) and select one of these entries:

* **Status**: check which account you're signed in to
* **Switch account**: open the sign-in screen and sign in with another account
* **Sign out**: sign out of your Anthropic account. You also [lose saved MCP server logins and plugin secrets](/docs/en/troubleshoot-install#not-logged-in-or-token-expired).

If you use a [third-party provider](#use-third-party-providers), you won't see the **Sign out** entry. In most cases, you won't see the **Switch account** entry either.

### Use third-party providers

By default, Claude Code connects directly to Anthropic's API. If you use Claude through Amazon Bedrock, Google Cloud's Agent Platform, or Microsoft Foundry, follow these steps to connect the VS Code extension to that provider:

**1. Turn off the sign-in screen**

Open the [**Disable Login Prompt** setting](vscode://settings/claudeCode.disableLoginPrompt), or search VS Code's settings for `claudeCode.disableLoginPrompt`, and check the box.

**2. Set up your provider**

Follow the guide for [Amazon Bedrock](/docs/en/amazon-bedrock), [Google Cloud's Agent Platform](/docs/en/google-vertex-ai), or [Microsoft Foundry](/docs/en/microsoft-foundry).

**3. Save your provider's environment variables**

Put the environment variables from your provider's guide, such as `CLAUDE_CODE_USE_FOUNDRY` for Microsoft Foundry, in the [`env`](/docs/en/settings-reference#env) block of `~/.claude/settings.json` so that both the extension and the [Claude Code CLI](/docs/en/vs-code-settings#vs-code-extension-vs-claude-code-cli) read them.
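
Step 3 can be sketched as a small script that adds variables to the `env` block without overwriting your other settings. It assumes the file is plain JSON and that `"1"` is the value that turns on `CLAUDE_CODE_USE_FOUNDRY`, so confirm the value and any other required variables in your provider's guide. The `save_env` helper is hypothetical.

```python
import json
from pathlib import Path

SETTINGS_PATH = Path.home() / ".claude" / "settings.json"

# Assumption: "1" turns the provider on. Add the rest from your provider's guide.
FOUNDRY_ENV = {"CLAUDE_CODE_USE_FOUNDRY": "1"}


def save_env(settings_path: Path, variables: dict[str, str]) -> dict:
    """Hypothetical helper: merge variables into the settings file's env block."""
    settings = {}
    if settings_path.exists():
        # Assumption: the file is plain JSON with no comments.
        settings = json.loads(settings_path.read_text(encoding="utf-8"))

    # Create the env block if it's missing, then add or replace these keys only.
    settings.setdefault("env", {}).update(variables)

    settings_path.parent.mkdir(parents=True, exist_ok=True)
    settings_path.write_text(json.dumps(settings, indent=2) + "\n", encoding="utf-8")
    return settings
```

Call `save_env(SETTINGS_PATH, FOUNDRY_ENV)` to update your own file. Merging keeps any keys that are already there, including other entries in `env`.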

On a third-party provider, features that need a claude.ai account, such as [plan usage bars](#check-account-and-usage), [voice dictation](/docs/en/voice-dictation), and [resuming cloud sessions](/docs/en/vs-code-guide#resume-cloud-sessions-from-claude-ai), aren't available.

### Sign in to a Claude apps gateway

If your organization runs a [Claude apps gateway](/docs/en/claude-apps-gateway), you can sign in to it from the chat panel once the [gateway URL is set](/docs/en/claude-apps-gateway#set-the-gateway-url) on your computer. Gateway sign-in from the chat panel requires Claude Code v2.1.316 or later.

**1. Open the sign-in screen**

If you see a conversation in place of the sign-in screen, type `/` in the prompt box and select **Sign in to Cloud gateway**. If you don't see that entry, select **Switch account**.

**2. Select the gateway**

On the sign-in screen, click the button labeled **Cloud gateway**.

**3. Check the gateway's identity**

Compare the gateway URL and any certificate fingerprint you're shown with what your administrator published. If either differs, click **Cancel sign-in** and tell your administrator. Otherwise, click **Sign in** for the URL and **Yes, trust this gateway** for the fingerprint.

**4. Check the code in your browser**

On the page that opens in your browser, check that the code matches the one in the chat panel. If it does, continue and sign in with your work account. If it doesn't, close the page and tell your administrator.
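
A fingerprint is easy to misread, so the comparison in step 3 can be sketched in code. The function name is hypothetical, and this isn't the check the extension itself performs.

```python
from typing import Optional


def gateway_matches(
    shown_url: str,
    published_url: str,
    shown_fingerprint: Optional[str] = None,
    published_fingerprint: Optional[str] = None,
) -> bool:
    """Hypothetical helper: True only if what you see matches what was published."""
    # Ignore trailing slashes, and require the rest of the URL to be identical.
    if shown_url.rstrip("/") != published_url.rstrip("/"):
        return False
    # No fingerprint was shown, so the URL is the only value to compare.
    if shown_fingerprint is None:
        return True
    # A fingerprint was shown but there's nothing to compare it with.
    if published_fingerprint is None:
        return False
    shown = shown_fingerprint.strip()
    return bool(shown) and shown == published_fingerprint.strip()
```

If the result is `False`, click **Cancel sign-in** and tell your administrator.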

If the sign-in screen shows a message that ends with `managed by your organization and must be completed in the terminal.`, update the VS Code extension. If the message persists, or you'd rather not update, [install the Claude Code CLI](/docs/en/setup), click **Run `claude` in terminal**, and run `/login` there.
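
To see whether you need that update, you can read the installed version from `code --list-extensions --show-versions`, which prints one `publisher.name@version` entry per line. This sketch assumes the extension's version number matches the Claude Code version it includes and that the `code` launcher is on your `PATH`. The function names are hypothetical.

```python
import shutil
import subprocess
from typing import Optional

EXTENSION_ID = "anthropic.claude-code"
# The minimum version for gateway sign-in from the chat panel.
MIN_GATEWAY_VERSION = (2, 1, 316)


def find_version(listing: str) -> Optional[tuple[int, ...]]:
    """Hypothetical helper: return the extension's version, or None if absent."""
    for line in listing.splitlines():
        name, _, version = line.strip().partition("@")
        if name.lower() == EXTENSION_ID and version:
            # Drop any suffix after a hyphen, then split into numbers.
            return tuple(int(part) for part in version.split("-")[0].split("."))
    return None


def supports_gateway(listing: str) -> bool:
    """Hypothetical helper: True if the extension is installed and new enough."""
    # Assumption: the extension version matches the bundled Claude Code version.
    version = find_version(listing)
    return version is not None and version >= MIN_GATEWAY_VERSION


def list_extensions() -> str:
    """Hypothetical helper: return the listing, or "" if `code` isn't found."""
    # Assumption: the `code` launcher is on PATH.
    launcher = shutil.which("code")
    if launcher is None:
        return ""
    result = subprocess.run(
        [launcher, "--list-extensions", "--show-versions"],
        capture_output=True, text=True, check=True,
    )
    return result.stdout
```

Call `supports_gateway(list_extensions())`. A `False` result means the extension is too old or isn't installed, or the launcher wasn't found.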

### Check account and usage

To see your plan usage or a session's cost, type `/usage` in the [prompt box](/docs/en/vs-code-guide#use-the-prompt-box). The figures in the dialog that opens depend on how you signed in:

* **A claude.ai subscription**: you see bars for your plan limits and a [breakdown of what counts against them](/docs/en/costs#plan-usage-breakdown)
* **Sign-ins without plan limits, such as an API key or a third-party provider**: you see this session's cost and token usage

## Next steps

These pages cover everyday tasks, fixes, settings, and policies for the VS Code extension:

* [Use the VS Code extension](/docs/en/vs-code-guide): chat with Claude, review edits, manage sessions, and connect tools
* [Troubleshoot the VS Code extension](/docs/en/vs-code-troubleshooting): look up an error or fix a chat panel that doesn't open
* [Settings and shortcuts](/docs/en/vs-code-settings): move the chat panel, find a shortcut, or [use a screen reader](/docs/en/vs-code-settings#use-a-screen-reader)
* [VS Code extension vs. Claude Code CLI](/docs/en/vs-code-settings#vs-code-extension-vs-claude-code-cli): see what they share and what's CLI-only
* [Disable or uninstall the VS Code extension](/docs/en/vs-code-settings#uninstall-the-extension): turn it off or remove it
* [Security](/docs/en/security) and [data usage](/docs/en/data-usage): Claude Code's safeguards and data policies