# Use the VS Code extension
Source: https://code.claude.com/docs/en/vs-code-guide

Chat with Claude in VS Code: add files, switch models, review and undo edits, manage sessions, and connect MCP servers, plugins, and Chrome.

Once you [install the VS Code extension](/docs/en/vs-code#install-the-extension) and sign in, you can chat with Claude, review its edits, manage sessions, and connect other tools.

## Parts of the VS Code extension

The VS Code extension adds a chat panel where you talk with Claude, a list of your sessions, and icons that open them.

![VS Code window with seven numbered parts: Activity Bar Claude icon, sessions list, editor Claude icon, chat panel, Session history button, prompt box, and Status Bar entry](https://mintcdn.com/claude-code/hNjiHY9k1nEaBylM/images/vs-code-window-parts.png?fit=max\&auto=format\&n=hNjiHY9k1nEaBylM\&q=85\&s=c6a1618d76297e4cd1947d3bef552a21)

The following table describes each numbered part:

| Number | Part | Use it to |
| :- | :- | :- |
| 1 | Claude icon in the Activity Bar | Open the sessions list (2) |
| 2 | [Sessions list](#resume-past-conversations) | See past and running conversations for the folder you have open |
| 3 | Claude icon in the editor | Open the chat panel (4) while you have a file open |
| 4 | [Chat panel](#use-the-chat-panel) | Read your conversation with Claude, in an [editor tab or a sidebar](/docs/en/vs-code-settings#choose-where-claude-lives) |
| 5 | [**Session history** button](#resume-past-conversations) | Find a past conversation |
| 6 | [Prompt box](#use-the-prompt-box) | Type prompts, attach files, and pick a model |
| 7 | **Claude Code** in the Status Bar | Open the chat panel (4), with or without a file open |

You can also open the chat panel from the Command Palette: press `Cmd+Shift+P` (Mac) or `Ctrl+Shift+P` (Windows/Linux) and run **Claude Code: Open in New Tab**.

> [!NOTE]
>
> The screenshots show the default design for first-time installs in desktop VS Code as of v2.1.339. If your chat panel looks different, turn on the [**New Look** setting](/docs/en/vs-code-settings#turn-the-new-look-on-or-off).

## Chat with Claude

You talk with Claude in the [chat panel](#other-ways-to-open-claude-code), which shows your conversation above the prompt box. To open it, open a file and click the Claude icon at the top right of the editor.

### Attach files, switch models, and run commands

The prompt box is where you write to Claude and control the conversation. Find it at the bottom of the chat panel. Press `Enter` to send a prompt and `Shift+Enter` to add a new line.

This close-up numbers the controls in the prompt box:

![Prompt box with six numbered controls: 1 plus, 2 slash, 3 model name, 4 X beside the selected line count, 5 mode name, and 6 send arrow](https://mintcdn.com/claude-code/hNjiHY9k1nEaBylM/images/vs-code-prompt-box.png?fit=max\&auto=format\&n=hNjiHY9k1nEaBylM\&q=85\&s=ab5bc3230ca5f0e0244cc57a9e435ca5)

This table describes each numbered control:

| Number | Control | Click it to |
| :- | :- | :- |
| 1 | **+** | [Attach a file](#add-context-to-a-prompt) |
| 2 | **/** | Open the [command menu](/docs/en/vs-code-settings#command-menu) to run commands, change settings, or [switch accounts](/docs/en/vs-code#switch-accounts-or-sign-out) |
| 3 | Model name | [Change the model and how much it thinks](#change-the-model-and-effort-level) |
| 4 | **X** beside the selected line count | [Exclude the selected lines](#keep-your-selection-and-open-file-out-of-your-messages) from your message |
| 5 | Mode name, such as **Auto** | [Choose when Claude asks for permission](#switch-permission-modes) |
| 6 | Arrow | Send your prompt |

While Claude works and the prompt box is empty, the arrow becomes a **Stop** button that stops the response. Work that Claude started [in the background](#monitor-background-processes) can keep running after you click **Stop**.

### Add context to a prompt

By default, Claude sees which file you have open and the text you select. You can add files, lines, terminal output, or attachments in these ways:

* **A file or folder**: type `@` and part of its name in the prompt box, then select a match. For example, `@auth` matches `auth.js` and `AuthService.ts`. You can also right-click a file or folder in VS Code's Explorer and select **Claude Code: Add to Chat**.
* **Specific lines**: select them in the editor and press `Option+K` (Mac) or `Alt+K` (Windows/Linux) to insert a reference such as `@app.ts#5-10`.
* **Terminal output**: type `@terminal:` and the terminal's title in the prompt box, with underscores in place of spaces. For example, type `@terminal:dev_server` for a terminal titled "dev server".
* **An attachment**: paste an image into the prompt box, or click the prompt box's **+** button and select **Attach file**.

This screenshot shows a question about two selected lines in a Python file:

![VS Code editor with lines 2-3 selected in a Python file, and the chat panel showing a question about those lines with an @-mention reference](https://mintcdn.com/claude-code/hNjiHY9k1nEaBylM/images/vs-code-send-prompt.png?fit=max\&auto=format\&n=hNjiHY9k1nEaBylM\&q=85\&s=307b457c2cd9e1a75826386b37f41070)

#### Keep your selection and open file out of your messages

To drop one selection from your message, click the **X** beside the [selected line count](#use-the-prompt-box) in the prompt box. The count returns when you select different text.

To stop sending your selection or the open file's path automatically, turn off the matching VS Code setting:

* **Selected text**: turn off the [Attach Selection setting](vscode://settings/claudeCode.attachSelection). Requires Claude Code v2.1.300 or later.
* **Open file**: turn off the [Attach Open File setting](vscode://settings/claudeCode.attachOpenFile). The file stays out unless your message includes text you selected in it.

Both settings also apply when you run the [Claude Code CLI](/docs/en/vs-code-settings#run-cli-in-vs-code) in VS Code's integrated terminal. Only the chat panel [withholds text you select in some excluded or ignored files](/docs/en/vs-code-settings#selected-text-from-excluded-or-ignored-files).
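
If you prefer to edit VS Code's `settings.json` directly, this minimal sketch turns off both settings. The setting IDs come from the setting links in this section. It assumes both settings are booleans, so confirm the values in the Settings editor.

```jsonc
{
  // Assumed boolean: stop sending the text you select
  "claudeCode.attachSelection": false,
  // Assumed boolean: stop sending the open file's path
  "claudeCode.attachOpenFile": false
}
```

With both settings off, you can still add context on purpose with an `@` reference.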

### Let Claude read your terminal commands and open tabs

In the chat panel, Claude can look up what you ran in VS Code's integrated terminal and which files you have open. For example, you can ask "why did my build fail?" without pasting the output. Requires extension version 2.1.339 or later. If this doesn't work, see [Claude can't see your terminal commands or open tabs](/docs/en/vs-code-troubleshooting#troubleshoot-access-to-your-terminal-and-tabs).

Unless you [add a rule](#control-access-to-your-terminal-and-tabs), your [permission mode](#switch-permission-modes) controls whether Claude asks you first:

* **Manual or Accept edits**: Claude asks by default. The **Allow reading this terminal text?** prompt shows the text Claude would receive.
* **Auto, Plan, or Bypass permissions**: Claude might not ask. If you have a [`Read` deny rule](/docs/en/permissions#read-and-edit), Claude asks before it reads your terminal.

> [!WARNING]
>
> Terminal output can include secrets or the contents of files you keep from Claude. The VS Code extension masks likely secrets in the output Claude looks up but can miss some. `Read` rules, [hooks](/docs/en/hooks) on the `Read` tool, and the [sandbox](/docs/en/sandboxing) don't filter terminal text. If you rely on them to hide files, [have Claude ask first](#control-access-to-your-terminal-and-tabs).
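
As an illustration, this sketch shows a `Read` deny rule in a Claude Code settings file. The `./.env` path is a hypothetical example of a file you keep from Claude, so replace it with your own.

```json
{
  "permissions": {
    "deny": ["Read(./.env)"]
  }
}
```

A rule like this makes Claude ask before it reads your terminal, but it doesn't filter the text. If you printed the file in a terminal, check the permission prompt for its contents before you allow the read.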

#### Have Claude ask first, or turn off terminal and tab access

To have Claude ask before it reads your terminal or lists your tabs, add an `ask` [permission rule](/docs/en/permissions#mcp) for the tool it uses. To turn a tool off, add a `deny` rule.

Use these tool names in your rules:

| Tool | What Claude receives |
| :- | :- |
| `mcp__claude-vscode__getTerminalCommands` | Recent commands started in a workspace folder, in terminals that are still open, with their exit codes and the end of their output |
| `mcp__claude-vscode__getOpenEditors` | The paths of the workspace files in your editor tabs, the line numbers in view, and which files have unsaved changes |

To add a rule, type `/` in the [prompt box](#use-the-prompt-box) and select **Permissions**, or edit `~/.claude/settings.json`.

The VS Code extension picks up rules from the same places as the Claude Code CLI: your user, project, and local [settings files](/docs/en/settings#settings-files-and-who-they-affect) and your organization's [managed settings](/docs/en/managed-settings).

With the following rules in `~/.claude/settings.json`, Claude asks before it reads your terminal and can't list your tabs:

```json
{
  "permissions": {
    "ask": ["mcp__claude-vscode__getTerminalCommands"],
    "deny": ["mcp__claude-vscode__getOpenEditors"]
  }
}
```

Your active file and selection reach Claude separately from these tools, so these rules don't affect them. To stop sending them, [keep your selection and open file out of your messages](#keep-your-selection-and-open-file-out-of-your-messages).
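
To turn off both tools for one project, you can deny them in the project settings file. This minimal sketch assumes that file is `.claude/settings.json` at the project root:

```json
{
  "permissions": {
    "deny": [
      "mcp__claude-vscode__getTerminalCommands",
      "mcp__claude-vscode__getOpenEditors"
    ]
  }
}
```

If the file already has a `deny` list, add the two tool names to it instead of replacing it.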

### Queue a message while Claude works

To queue your next prompt, send it while Claude is working. The [queued message](/docs/en/interactive-mode#queue-messages-while-claude-works) keeps the selection you had when you sent it.

### Change the model and effort level

To switch models, click the current model's name at the bottom of the [prompt box](#use-the-prompt-box), or type `/model` there. The model picker that opens also has these controls when the model supports them:

* **Effort**: select an [effort level](/docs/en/model-config#adjust-effort-level). The `max` level lasts for this session, and any other level becomes your default for that model.
* **Ultracode**: turn on this switch to have Claude plan a multi-agent [workflow](/docs/en/workflows#let-claude-decide-with-ultracode) for each substantive task in this session. Requires [dynamic workflows](/docs/en/workflows).

[Extended thinking](/docs/en/model-config#extended-thinking) lets Claude spend more time reasoning through complex problems. To turn off extended thinking on models that allow it, type `/` in the prompt box and turn off the **Thinking** switch.

### Work with Claude's responses

This table shows how to save, search, read, and ask about a conversation. Type commands that start with `/` in the prompt box.

| To | Do this |
| :- | :- |
| Copy a response | Hover over it and click **Copy response**, or type `/copy` for the latest one |
| Save a response to come back to | Hover over it and click **Bookmark response**. To reread this session's bookmarks next to the conversation, type `/bookmarks` and select one |
| Copy the whole conversation as plain text or save it to a file | Type `/export` |
| Search the conversation | Click in the chat panel and press `Cmd+F` (Mac) or `Ctrl+F` (Windows/Linux). In the sidebar, search requires the [**New Look** setting](/docs/en/vs-code-settings#turn-the-new-look-on-or-off) and extension version 2.1.339 or later |
| [Ask a side question](/docs/en/interactive-mode#side-questions-with-%2Fbtw) without adding to the conversation | Type `/btw` and your question |
| Collapse tool calls, results, and thinking into expandable rows | Type `/` and select **Focus view** |

### View diagrams in responses

Claude can write flowcharts and other diagrams in [Mermaid](https://mermaid.js.org/), a text format for diagrams. To see them as drawings instead of code, turn on the [**New Look** setting](/docs/en/vs-code-settings#turn-the-new-look-on-or-off). Diagrams require version 2.1.334 or later of the VS Code extension.

### Check context usage and the prompt cache

Two indicators in the prompt box tell you how full the conversation is and when a response can cost more:

* **Context indicator**: shows how much of the [context window](/docs/en/context-window) you've used, and appears by default once that's more than half. The conversation [compacts](/docs/en/context-window#what-survives-compaction) automatically when it needs room. To compact sooner, type `/compact` in the prompt box.
* **Clock icon**: tracks [when the prompt cache expires](/docs/en/prompt-caching#check-the-prompt-cache-in-vs-code). After that, the next response can be slower and more expensive.

## Control and review edits

You can check Claude's work at three points: [approve a plan](#review-a-plan) before Claude starts, [review each edit](#review-a-proposed-edit) as Claude proposes it, or [read the changes](#review-a-sessions-changes) afterward. To undo edits, [rewind your files to an earlier message](#rewind-with-checkpoints).

### Switch permission modes

The [permission mode](/docs/en/permission-modes) controls when Claude asks for approval. To switch, click the current mode's name at the bottom of the [prompt box](#use-the-prompt-box) and select a permission mode:

* **Auto**: a second model reviews most actions instead of asking you. See [auto mode](/docs/en/permission-modes#eliminate-prompts-with-auto-mode) for what it reviews and blocks.
* **Manual**: Claude asks permission before file edits and most shell commands.
* **Plan**: Claude describes what it intends to do and waits for your approval before making changes.
* **Accept edits**: Claude edits [most files](/docs/en/permission-modes#protected-paths) in your workspace without asking.

To change the permission mode new conversations start in, see [how the VS Code extension chooses the starting permission mode](/docs/en/permission-modes#switch-permission-modes).
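
One possible way to set a default is in your VS Code user settings. This sketch uses the `claudeCode.initialPermissionMode` setting, which pins the permission mode conversations start in. Check the linked page for the order of precedence.

```json
{
  "claudeCode.initialPermissionMode": "plan"
}
```

To check the result, start a new conversation and look at the mode name in the prompt box.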

### Review a plan before Claude starts

To agree on an approach before Claude makes changes, [switch the permission mode](#switch-permission-modes) to **Plan** and send your task. To do both in one step, type `/plan` followed by the task in the prompt box.

This example plans a bug fix. Replace the text after `/plan` with your task:

```text
/plan fix the auth bug
```

The finished plan opens in the editor as a Markdown document. To give feedback before Claude starts, add inline comments to the plan. Then accept the plan or send your feedback from the approval prompt in the chat panel. To reopen the plan while you're in plan mode, type `/plan` in the prompt box.

### Review a proposed edit

When Claude asks permission to edit a text file, as it does in [Manual mode](#switch-permission-modes), a diff opens in the editor.

For example, this screenshot shows a proposed edit to a Python file and the permission prompt:

![VS Code showing a diff of Claude's proposed changes with a permission prompt asking whether to make the edit](https://mintcdn.com/claude-code/hNjiHY9k1nEaBylM/images/vs-code-edits.png?fit=max\&auto=format\&n=hNjiHY9k1nEaBylM\&q=85\&s=2b8d45dbd3fd991d1528d2823a150b4e)

> [!WARNING]
>
> Leave the diff open and unsaved until you click **Yes** or **No** in the chat panel. If you save the diff, you can accept the edit by accident. If you close it, you might lose your adjustments or reject the edit.

You can adjust the edit in these ways:

* **Keep some of the changes**: use the **Accept this change** and **Reject this change** buttons under a change, in diffs with up to 100 changes. With the [**New Look** setting](/docs/en/vs-code-settings#turn-the-new-look-on-or-off) on, you see the buttons on one change at first, and they move to the next as you decide.
* **Rewrite a change**: type in the diff.

To finish, click **Yes** in the chat panel to apply the edit with your adjustments, or **No** to reject it.

### Review changes after Claude edits

To see the files Claude edited in this session, run **Claude Code: Review Session Changes** from the Command Palette. A read-only diff tab opens. The tab can omit some files, such as those changed only by shell commands.

### Rewind with checkpoints

To undo Claude's file edits, go to the chat panel, hover over the message you sent before them, click its curved arrow button, and select **Rewind code to here**. See the [other rewind options](/docs/en/checkpointing#rewind-in-vs-code) and [what rewinding can't undo or can overwrite](/docs/en/checkpointing#limitations).

### Commit changes and open a pull request

When you're done reviewing, ask Claude to commit the edits or [open a pull request](/docs/en/common-workflows#create-pull-requests).

### Edit Jupyter notebooks

To have Claude work from your latest cells, save the notebook before you ask for an edit.

After Claude replaces a code cell, [rerun it to restore its output](/docs/en/tools-reference#replacing-a-cell-clears-its-saved-outputs-in-the-file).
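
A notebook file stores each cell's outputs as JSON next to its source, and replacing a cell clears its saved outputs, which is why a replaced cell needs a rerun. This sketch shows roughly what part of a replaced code cell looks like in the `.ipynb` file. The `id` and `source` values are hypothetical.

```json
{
  "cell_type": "code",
  "id": "hypothetical-cell-id",
  "metadata": {},
  "outputs": [],
  "source": ["print(1 + 1)"]
}
```

The empty `outputs` array fills in again after you rerun the cell and save the notebook.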

## Manage sessions and background tasks

Each conversation with Claude is saved as a session, so you can come back to a task or work on several side by side.

### Resume past conversations

Click the **Session history** button at the top of the chat panel to access your past conversations, then click one to resume it. If you don't see the button, click the Claude icon in the [Activity Bar](#other-ways-to-open-claude-code) to open the sessions list.

For example, this screenshot shows the **Session history** button and four past sessions:

![Chat panel with the Session history button outlined at the top right and the list of past sessions outlined below it](https://mintcdn.com/claude-code/hNjiHY9k1nEaBylM/images/vs-code-session-history.png?fit=max\&auto=format\&n=hNjiHY9k1nEaBylM\&q=85\&s=81de9422111ca814a50aa14f5c3c1bec)

### Find a missing session

If a conversation isn't in [Session history or the sessions list](#resume-past-conversations), check these places:

* **Archived sessions**: turn off any [filters](#filter-the-sessions-list), then expand **Archived sessions** at the bottom of either list. By default, sessions [move there](#archive-or-restore-a-session) after 14 days without activity.
* **Another folder**: the lists show sessions for the folder you have open. Open the folder where you started the conversation.
* **The Cloud tab**: look there for [sessions you started on claude.ai](#resume-cloud-sessions-from-claude-ai).

An older conversation may be gone, because Claude Code [deletes sessions after 30 days by default](/docs/en/claude-directory#cleaned-up-automatically), including archived ones.
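
To keep sessions longer, you can raise the retention period in `~/.claude/settings.json`. This sketch assumes the `cleanupPeriodDays` key from Claude Code's settings controls the cleanup, and 90 days is an arbitrary example value:

```json
{
  "cleanupPeriodDays": 90
}
```

A longer period doesn't bring back sessions that were already deleted.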

If you use the [`claudeProcessWrapper` setting](/docs/en/vs-code-settings#extension-settings), update the VS Code extension to 2.1.304 or later to see missing conversations.

### Resume cloud sessions from claude.ai

If you signed in with a claude.ai subscription, you can continue a [cloud session](/docs/en/claude-code-on-the-web) on your computer. When you resume a cloud session, the VS Code extension downloads a copy of the conversation history; changes don't sync back to claude.ai.

To resume a cloud session, open [Session history or the sessions list](#resume-past-conversations), click the **Cloud** tab, and select the session. In versions before v2.1.333, click the **Web** tab instead. When the folder you have open is a GitHub repository, the tab shows only that repository's sessions.

### Run multiple conversations

To work on another task in parallel, run **Claude Code: Open in New Tab** or **Claude Code: Open in New Window** from the Command Palette. To try a second approach with the same history, type `/fork` in the prompt box after Claude finishes responding.

To know when to go back to a conversation's tab, check the color of the dot on its icon:

* **Blue**: Claude is waiting for your permission
* **Orange**: Claude finished while the tab was hidden

### Check on subagents and background tasks

To see a session's [subagents](/docs/en/sub-agents) and [background tasks](/docs/en/tools-reference#background-commands), such as a dev server, type `/tasks` in the prompt box. The agent map opens and lists them. To read a subagent's or task's activity or stop it, click its row to open its card.

### Move a running command or subagent to the background

If a command or subagent keeps Claude waiting, click **Run in background** below its entry in the chat panel. Claude continues its turn and is notified when the work finishes. If you don't see the **Run in background** action, check [when it appears](/docs/en/vs-code-troubleshooting#the-run-in-background-action-is-missing-under-a-subagent).

### Rename, archive, or delete a session

You can rename, archive, restore, or delete a session from the [sessions list](#resume-past-conversations):

* **Rename**: hover over the session and click the rename icon.
* **Archive**: hover over the session and click the archive icon.
* **Restore**: turn off any [filters](#filter-the-sessions-list), expand **Archived sessions**, hover over the session, and click **Unarchive session**.
* **Delete**: right-click a session that isn't open in a chat and select **Delete...**. You can't undo a delete. Requires the [**New Look** setting](/docs/en/vs-code-settings#turn-the-new-look-on-or-off) and Claude Code v2.1.339 or later.

Sessions are archived automatically after 14 days without activity unless they're open, unread, or in a [group](#organize-sessions-into-groups). To change the number of days or turn off automatic archiving, use the [`archiveInactiveSessions` setting](/docs/en/vs-code-settings#extension-settings). [Automatic cleanup](/docs/en/claude-directory#cleaned-up-automatically) still deletes archived sessions.
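
As a sketch, the following entry in VS Code's `settings.json` shortens the archive delay. It assumes the setting uses the same `claudeCode.` prefix as the extension's other settings and accepts a number of days. Check the Settings editor for the values it actually accepts.

```jsonc
{
  // Assumed key prefix and value type: days without activity before archiving
  "claudeCode.archiveInactiveSessions": 7
}
```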

### Organize sessions into groups

To add a session to a new or existing group, or remove it from one, right-click it in the [sessions list](#resume-past-conversations) and select from the menu. The [menu's labels](/docs/en/vs-code-settings#differences-with-new-look-off) depend on the **New Look** setting. To move several sessions, `Cmd`-click (Mac) or `Ctrl`-click (Windows/Linux) each one, then right-click the selection.

To rename or delete a group, right-click its header in the sessions list. When you delete a group, its sessions return to the ungrouped list.

### Filter the sessions list

To narrow a long sessions list in the Activity Bar, use the filters at the top of the list. Requires Claude Code v2.1.271 or later. Archived sessions don't appear while a filter is on.

* **Filter by status**: click the funnel icon, then check the states you want to see, such as **Needs input**, **Working**, or **Completed**.
* **Active**: turn on this toggle to show only sessions that need your input, are working, or are unread, plus the session in the Claude tab you last focused. If you don't see the toggle, check **Active** in the **Filter by status** menu instead.

When the **Active** filter is on and you check other entries in the **Filter by status** menu, the list also shows every session that matches a checked entry.

### Continue conversations after a reload

After you reload the window or restart VS Code, your conversation can come back where you had it:

* **In an editor tab**: the conversation comes back with its tab.
* **In the sidebar**: the conversation comes back if you sent a message or Claude finished responding within the last 10 minutes. To reopen it yourself, [resume it](#resume-past-conversations).

If the reload interrupted Claude within the last hour, Claude continues the interrupted step by default. In some cases, such as when another Claude Code process has the session open, Claude waits for you instead. To make Claude wait for you after every reload, uncheck the [`continueAfterReload` setting](/docs/en/vs-code-settings#extension-settings).
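
In VS Code's `settings.json`, unchecking the setting likely corresponds to the following entry. This sketch assumes the setting uses the same `claudeCode.` prefix as the extension's other settings.

```jsonc
{
  // Assumed key prefix: wait for your input after a reload
  "claudeCode.continueAfterReload": false
}
```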

> [!NOTE]
>
> [Variables](/docs/en/env-vars#variables) that start with `CLAUDE_CODE_RESUME_` have no effect in the chat panel when you set them in VS Code's environment or the [`environmentVariables` setting](/docs/en/vs-code-settings#startup-settings).

## Connect MCP servers, plugins, and Chrome

You can connect Claude to other services with [Model Context Protocol (MCP)](/docs/en/mcp) servers, add features with [plugins](/docs/en/plugins/overview), and let Claude use your Chrome browser.

### Connect to external tools with MCP

To give Claude access to external tools, databases, and APIs, add an [MCP server](/docs/en/mcp) with these steps:

1. Type `/mcp` in the [prompt box](#use-the-prompt-box).
2. In the dialog, click **Add server** and enter a name.
3. For a local command, select the stdio transport and enter the command. For a URL, select the HTTP transport and enter the URL.
4. Select a [scope](/docs/en/mcp#mcp-installation-scopes), then click **Add server** at the bottom of the form.
5. Start a new conversation, type `/mcp` again, and check that the server shows **Connected**.
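
To show how the two transports differ, this sketch lists one stdio server and one HTTP server as they might appear at project scope. It assumes project-scoped servers are stored in a `.mcp.json` file at the project root. The server names, script path, and URL are hypothetical.

```json
{
  "mcpServers": {
    "hypothetical-local-server": {
      "type": "stdio",
      "command": "node",
      "args": ["./tools/hypothetical-server.js"]
    },
    "hypothetical-remote-server": {
      "type": "http",
      "url": "https://mcp.example.com/mcp"
    }
  }
}
```

A stdio server runs as a process on your computer, while an HTTP server is reached at its URL.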

From the `/mcp` dialog, you can sign in to a server, reconnect it, or turn it off. You can also remove a server saved at local, user, or project scope.

To use servers from `.vscode/mcp.json` or your VS Code profile's `mcp.json` file with Claude, add them in the `/mcp` dialog too.
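
For example, suppose `.vscode/mcp.json` has the following entry. This sketch assumes VS Code's format, which lists servers under a `servers` key. The server name and URL are hypothetical.

```json
{
  "servers": {
    "hypothetical-docs-server": {
      "type": "http",
      "url": "https://docs-mcp.example.com/mcp"
    }
  }
}
```

To add this server for Claude, click **Add server** in the `/mcp` dialog, enter the same name, select the HTTP transport, and paste the `url` value.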

### Manage plugins

[Plugins](/docs/en/plugins/overview) add [skills](/docs/en/skills), [hooks](/docs/en/hooks-guide), and MCP servers to Claude Code. To install a plugin, type `/plugins` in the [prompt box](#use-the-prompt-box) to open the plugins dialog. Click **Install** on the plugin's row and select a [scope](/docs/en/plugins/install#choose-an-install-scope). From the plugins dialog, you can also [configure or uninstall plugins and manage marketplaces](/docs/en/plugins/install#manage-plugins-in-vs-code).
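
The scope you select affects where the choice is recorded. As a rough sketch, this assumes a project-scoped install adds an `enabledPlugins` entry to `.claude/settings.json`, keyed as `plugin@marketplace`. The plugin and marketplace names are hypothetical.

```json
{
  "enabledPlugins": {
    "hypothetical-plugin@hypothetical-marketplace": true
  }
}
```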

### Automate browser tasks with Chrome

To have Claude test a web app or read console logs, check the [Claude in Chrome prerequisites](/docs/en/chrome#prerequisites), then type `@browser` and the task in the prompt box. Claude opens new tabs for browser tasks and shares your browser's login state, so it can access any site you're already signed in to.

This example has Claude check a local dev server for console errors. Replace the address with your app's:

```text
@browser go to localhost:3000 and check the console for errors
```

To check or manage the connection to Chrome, type `/chrome` in the prompt box. See [when Claude asks before a browser action](/docs/en/chrome#permission-prompts-in-vs-code-sessions).

## Related resources

* [Settings and shortcuts](/docs/en/vs-code-settings): move the chat panel or find a shortcut
* [Troubleshoot the VS Code extension](/docs/en/vs-code-troubleshooting): look up an error or symptom