# VS Code extension settings and shortcuts
Source: https://code.claude.com/docs/en/vs-code-settings

Reference for Claude Code VS Code extension settings, commands, and shortcuts, plus using the CLI with VS Code and uninstalling.

This page covers the settings, commands, and keyboard shortcuts for the [VS Code extension](/docs/en/vs-code), and how to use it with the Claude Code CLI. To open the extension's settings, press `Cmd+,` (Mac) or `Ctrl+,` (Windows/Linux) in VS Code and search for "Claude Code".

Permission rules, hooks, and environment variables are [Claude Code settings](/docs/en/settings) that the extension shares with the CLI. Set them in `~/.claude/settings.json`, [share them with your team](/docs/en/settings#share-settings-with-your-team), or set them for an organization with [managed settings](/docs/en/managed-settings).

## Change common settings

You can change the VS Code extension's design, location, and font, and what it sends or suggests.

### Turn the New Look setting on or off

The **New Look** setting changes the design of the [chat panel](/docs/en/vs-code-guide#use-the-chat-panel) and the [sessions list](/docs/en/vs-code-guide#resume-past-conversations). It's on by default if you first installed the VS Code extension at version 2.1.339 or later in an up-to-date VS Code desktop app.

To check which design a window shows, type `/` in the [prompt box](/docs/en/vs-code-guide#use-the-prompt-box). If you see a **Turn off new look** entry, that window has New Look on.

To turn the setting on or off, follow these steps with version 2.1.333 or later of the VS Code extension:

**1. Open the New Look setting**

Open the [**New Look** setting](vscode://settings/claudeCode.newLook), or search VS Code's settings for `claudeCode.newLook`. Then select the **User** tab.

**2. Turn the setting on or off**

Check or uncheck the box. On versions before v2.1.335, select **On** (`true`) or **Off** (`false`) from the setting's dropdown instead.

**3. Reload the window**

Run **Developer: Reload Window** from the Command Palette in each open window. The chat panel and the sessions list then show the design you chose. If you checked the box and the design doesn't change, update VS Code and the extension, then reload again.
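
If you prefer to edit VS Code's user `settings.json` directly, steps 1 and 2 should reduce to one entry. This sketch assumes you open the file with **Preferences: Open User Settings (JSON)** and merge the entry into the settings already there:

```jsonc
{
  // Turn New Look off; use true to turn it on. Reload each window afterward.
  "claudeCode.newLook": false
}
```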

#### Controls that depend on the New Look setting

The following table shows common tasks whose controls differ with the **New Look** setting on and off:

| Task | Setting on | Setting off |
| :- | :- | :- |
| Open past conversations from a conversation's editor tab | **Session history** button | **Session history** button, or the [sessions list](/docs/en/vs-code-guide#resume-past-conversations) if the button is missing |
| Compact the conversation from the [context indicator](/docs/en/vs-code-guide#prompt-box-indicators) | Click the indicator, then click **Compact** | Click the indicator |
| Add a session to a [group](/docs/en/vs-code-guide#organize-sessions-into-groups) from the session's right-click menu | **Move to Group...** | **Add to group** or **New group from session** |
| Configure a plugin from its row in [`/plugins`](/docs/en/plugins/install#manage-plugins-in-vs-code) | **More actions > Configure options** | Gear icon |
| Uninstall a plugin from its row in `/plugins` | **More actions > Uninstall** | Trash icon |

### Choose where the chat panel opens

To choose where the chat panel opens, run one of these commands from the Command Palette:

* **Claude Code: Open in Side Bar**: keep it visible while you work
* **Claude Code: Open in New Tab**: open a new conversation as a tab beside your files

Claude Code then opens in that place by default.

When a conversation's tab opens in a new editor group, the VS Code extension locks that group, so files you open go to another group. To stop the extension from locking new groups, turn off the [`lockEditorGroups` setting](#appearance-settings). Groups that are already locked stay locked until you unlock them.
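
As a minimal sketch, these entries in VS Code's `settings.json` open Claude in an editor tab without locking its editor group. The combination of values is only an example:

```jsonc
{
  // "panel" opens Claude as an editor tab; "sidebar" opens it in the sidebar.
  "claudeCode.preferredLocation": "panel",
  // Stop locking new editor groups. Groups that are already locked stay locked.
  "claudeCode.lockEditorGroups": false
}
```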

### Change the chat panel's font

To change the chat panel's font, search VS Code's settings for `chat font`. The chat font settings also style VS Code's built-in chat.

The following table shows what each font setting changes:

| Setting | Applies to |
| - | - |
| [`chat.fontSize`](vscode://settings/chat.fontSize) | Size of the conversation text and the prompt box, in pixels. Code blocks and tool output scale with it. Requires VS Code 1.104 or later |
| [`chat.fontFamily`](vscode://settings/chat.fontFamily) | Font of the conversation text and the prompt box. Requires VS Code 1.104 or later |
| [`chat.editor.fontSize`](vscode://settings/chat.editor.fontSize) | Size of diffs, in pixels. With the [**New Look** setting](#turn-the-new-look-on-or-off) on, a size you set here also applies to code blocks and tool output. Requires Claude Code v2.1.300 or later |
| [`chat.editor.fontFamily`](vscode://settings/chat.editor.fontFamily) | Font of code blocks and tool output |
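
The four settings can be combined in VS Code's `settings.json`. In this sketch, the sizes and font names are placeholders, and the fonts are assumed to be installed on your machine:

```jsonc
{
  // Conversation text and prompt box. The size and font name are placeholders.
  "chat.fontSize": 15,
  "chat.fontFamily": "Inter",
  // Size of diffs, and font of code blocks and tool output. Also placeholders.
  "chat.editor.fontSize": 13,
  "chat.editor.fontFamily": "JetBrains Mono"
}
```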

### Keep selections in excluded or gitignored files out of your messages

By default, the VS Code extension adds the text you select in the editor to your message in the chat panel. For the following files, it adds at most the file's path, not the selected text:

* Files inside your workspace that match your `files.exclude` or `search.exclude` settings
* Files git ignores, as long as VS Code's `search.useIgnoreFiles` setting and the extension's [`respectGitIgnore` setting](#extension-settings) are both on, which is the default

This filter covers the chat panel only. When you run the [Claude Code CLI](#run-cli-in-vs-code) in VS Code's integrated terminal, Claude can receive text you select in these files. To exclude a file there, see [Editor context the CLI sends](#editor-context-the-cli-sends).
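
This sketch of a workspace `settings.json` covers both kinds of file for the chat panel. The `secrets` folder is a hypothetical name; replace the pattern with one that matches your project:

```jsonc
{
  // Hypothetical folder: selections in matching files stay out of chat panel messages.
  "search.exclude": {
    "**/secrets/**": true
  },
  // Both must be on for gitignored files to be filtered. Both are on by default.
  "search.useIgnoreFiles": true,
  "claudeCode.respectGitIgnore": true
}
```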

### Use or turn off suggested prompts

After Claude replies, the chat panel can show a suggested next prompt as gray italic text in the empty prompt box. Each suggestion uses a [short background request](/docs/en/interactive-mode#prompt-suggestions) that counts toward your plan's usage limits or API costs.

To use a suggestion, press `Tab`, then send it. To turn suggestions off for new and reopened sessions, uncheck the [`promptSuggestions` setting](#appearance-settings). The setting requires Claude Code v2.1.326 or later.

## VS Code extension settings

To change a Claude Code extension setting, search VS Code's settings for its full name. Each full name starts with `claudeCode.`, as in `claudeCode.useTerminal`. The **Minimum version** columns on this page refer to the extension's version.

### Permission and context settings

These settings control when Claude asks for approval and how it works with your editor's files:

| Setting | Default | Description | Minimum version |
| :- | :- | :- | :- |
| `initialPermissionMode` | - | The [permission mode new conversations start in](/docs/en/permission-modes#switch-permission-modes): `default`, `plan`, `acceptEdits`, or `bypassPermissions`, which needs `allowDangerouslySkipPermissions` on. The `default` value and its alias `manual` select **Manual** mode | - |
| `allowDangerouslySkipPermissions` | `false` | Add Bypass permissions to the mode selector. Use it only in sandboxes with no internet access | - |
| `attachOpenFile` | `true` | Add the path of the file that is open in the editor to your messages. When off, the path is added only along with text you select | v2.1.271 |
| `attachSelection` | `true` | Add the text you select in the editor to your messages and show it in the prompt box. When off, you can still [add a selection as an @-mention](/docs/en/vs-code-guide#add-context-to-a-prompt) | v2.1.300 |
| `respectGitIgnore` | `true` | Exclude files that match `.gitignore` patterns from @-mention suggestions for workspace-relative paths and from [selection context in the chat panel](#selected-text-from-excluded-or-ignored-files) | - |
| `autosave` | `true` | Auto-save files before the Read, Edit, and Write tools run | - |
| `showFixActions` | `true` | Show **Fix with Claude Code** on editor errors, warnings, and failed tests. Selecting it puts a fix request in the prompt box | v2.1.331 |

On v2.1.225 or later, VS Code reads `initialPermissionMode` from your user settings and ignores workspace values. In a WSL, SSH, or dev container window, set it in VS Code's remote settings.
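
For example, a cautious setup might start conversations in plan mode and stop adding editor context automatically. This is one possible combination, assumed to go in your user settings rather than a workspace file:

```jsonc
{
  // Read from user (or remote) settings only on v2.1.225 or later.
  "claudeCode.initialPermissionMode": "plan",
  // Don't add the open file's path or the selected text to messages automatically.
  "claudeCode.attachOpenFile": false,
  "claudeCode.attachSelection": false
}
```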

### Appearance settings

These settings control where Claude opens and what the chat panel shows:

| Setting | Default | Description | Minimum version |
| :- | :- | :- | :- |
| `newLook` | [Varies by install](#turn-the-new-look-on-or-off) | Switch the design of the chat panel and the sessions list. Requires a window reload | v2.1.333 |
| `useTerminal` | `false` | Launch Claude in terminal mode instead of the chat panel | - |
| `preferredLocation` | `panel` | Where Claude opens: `sidebar` or `panel` (editor tab) | - |
| `lockEditorGroups` | `true` | [Lock the editor groups Claude starts for its tabs](#choose-where-claude-lives), so files you open while a Claude tab is focused go to another group | v2.1.274 |
| `openSessionsInActiveGroup` | `false` | When no editor group has Claude tabs, use the active group for tabs you open from the sessions list | v2.1.335 |
| `focusView` | `false` | Hide tool calls, tool results, and thinking behind expandable rows. On v2.1.225 or later, Claude's latest to-do list stays visible | v2.1.221 |
| `scrollToBottomOnSend` | `true` | Scroll the conversation to the bottom when you send a message. When off, the conversation stays where you left it | v2.1.275 |
| `pinPrompt` | `true` | Keep your message pinned at the top while you scroll through Claude's reply | v2.1.330 |
| `showMessageTimestamps` | `true` | Show when each message was sent. With the [**New Look** setting](#turn-the-new-look-on-or-off) on, most timestamps appear on hover | v2.1.284 |
| `promptSuggestions` | `true` | Show a [suggested next prompt](#use-or-turn-off-suggested-prompts) in the prompt box after Claude replies | v2.1.326 |
| `contextUsageThreshold` | `50` | Show the context indicator when context usage exceeds this percentage | v2.1.330 |
| `spinnerVerbs` | `{"mode": "append", "verbs": []}` | Set the verbs the conversation spinner rotates through while a turn runs, with the same `mode` and `verbs` fields as the CLI's [`spinnerVerbs`](/docs/en/settings-reference#spinnerverbs) | - |
| `hideOnboarding` | `false` | Hide the onboarding checklist (graduation cap icon) | - |
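
The appearance settings take boolean, string, number, or object values. This sketch shows a few of them with their full names; the threshold and the verbs are made-up example values:

```jsonc
{
  // Collapse tool calls, tool results, and thinking into expandable rows.
  "claudeCode.focusView": true,
  // Stop showing suggested next prompts.
  "claudeCode.promptSuggestions": false,
  // Example value: show the context indicator once usage exceeds 70%.
  "claudeCode.contextUsageThreshold": 70,
  // Example verbs, using the default "append" mode.
  "claudeCode.spinnerVerbs": {
    "mode": "append",
    "verbs": ["Compiling", "Refactoring"]
  }
}
```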

### Keyboard and session settings

These settings control keyboard shortcuts, notifications, and what happens to idle or interrupted sessions:

| Setting | Default | Description | Minimum version |
| :- | :- | :- | :- |
| `useCtrlEnterToSend` | `false` | Use Ctrl/Cmd+Enter instead of Enter to send prompts | - |
| `escapeStopsClaude` | `true` | Stop Claude mid-turn with `Esc`. When off, click **Stop** instead. `Esc` still closes menus and declines permission requests and questions | v2.1.330 |
| `enableNewConversationShortcut` | `false` | Enable Cmd/Ctrl+N to start a new conversation | - |
| `enableReopenClosedSessionShortcut` | `true` | Use Cmd/Ctrl+Shift+T to [reopen the most recently closed Claude session tab](#vs-code-commands-and-shortcuts) | - |
| `archiveInactiveSessions` | `14` | [Archive a session automatically](/docs/en/vs-code-guide#archive-or-restore-a-session) after this many days without activity: `1`, `2`, `7`, or `14`. Set `0` to turn it off | v2.1.265 |
| `continueAfterReload` | `true` | After a window reload, Claude [continues the step that was interrupted](/docs/en/vs-code-guide#continue-conversations-after-a-reload) in the restored session | v2.1.274 |
| `systemNotifications` | `false` | Get a notification from your operating system when Claude finishes or needs your answer while you're in another window. Requires the [**New Look** setting](#turn-the-new-look-on-or-off) to be on | v2.1.354 |
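
As an illustrative combination, these entries change the send key, keep idle sessions out of the archive, and turn on notifications along with the setting they depend on:

```jsonc
{
  // Send prompts with Ctrl/Cmd+Enter instead of Enter.
  "claudeCode.useCtrlEnterToSend": true,
  // 0 turns automatic archiving off; the other values are 1, 2, 7, and 14.
  "claudeCode.archiveInactiveSessions": 0,
  // System notifications require New Look to be on.
  "claudeCode.newLook": true,
  "claudeCode.systemNotifications": true
}
```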

### Startup settings

These settings control how the VS Code extension starts Claude Code:

| Setting | Default | Description |
| :- | :- | :- |
| `environmentVariables` | `[]` | Set environment variables for chat panel sessions, as a list of objects with `name` and `value` fields |
| `usePythonEnvironment` | `true` | Activate the workspace's Python environment when running Claude. Requires the Python extension |
| `disableLoginPrompt` | `false` | Skip authentication prompts (for third-party provider setups) |
| `claudeProcessWrapper` | - | Executable used to launch the Claude process. The bundled binary path is passed as the first argument when present. Set this to a separately installed `claude` binary if the extension build doesn't include one for your platform |

If you set the [`CLAUDE_CONFIG_DIR`](/docs/en/env-vars) variable in the `environmentVariables` setting, use an absolute path. The extension doesn't expand `~` and ignores a relative value.
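
A minimal sketch of the list format, assuming a hypothetical config directory at `/home/alex/.claude-work`:

```jsonc
{
  "claudeCode.environmentVariables": [
    // Hypothetical path. It must be absolute: "~/.claude-work" isn't expanded.
    { "name": "CLAUDE_CONFIG_DIR", "value": "/home/alex/.claude-work" }
  ]
}
```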

#### Run your own Claude Code binary

To run your own `claude` binary in the chat panel when the VS Code extension bundles one, set `claudeProcessWrapper` to a binary from Claude Code v2.1.339 or later. Setting it also changes other behavior. For example, conversations can start in a different [permission mode](/docs/en/permission-modes#switch-permission-modes), and [terminal and tab access](/docs/en/vs-code-troubleshooting#troubleshoot-access-to-your-terminal-and-tabs) is unavailable.

An earlier binary reads the bundled binary path as a prompt and can fail with `unknown option` errors. To use an earlier binary on macOS or Linux, set `claudeProcessWrapper` to an executable shell script that drops its first argument and passes the rest to that binary.
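
These commands sketch one way to create such a script in the current folder. The file name `claude-wrapper.sh`, the binary path `/opt/claude-old/claude`, and the `OLD_CLAUDE` override variable are all hypothetical; adjust them to your setup:

```bash
# Hypothetical file name, created in the current folder.
wrapper="$PWD/claude-wrapper.sh"

# The quoted EOF keeps the variables below from expanding now.
cat > "$wrapper" <<'EOF'
#!/bin/sh
# Hypothetical path to the earlier binary; OLD_CLAUDE (also hypothetical) overrides it.
bin="${OLD_CLAUDE:-/opt/claude-old/claude}"

# Drop the bundled binary path that the extension passes as the first argument.
if [ "$#" -gt 0 ]; then
  shift
fi

# Replace this shell with the earlier binary and forward the remaining arguments.
exec "$bin" "$@"
EOF

chmod +x "$wrapper"

# Print the absolute path to use as the claudeProcessWrapper value.
echo "$wrapper"
```

Using `exec` means no extra shell process sits between the extension and the binary, and quoting `"$@"` keeps arguments that contain spaces intact.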

## Use the prompt box's command menu

To run a command or change how Claude Code is set up, type `/` in the [prompt box](/docs/en/vs-code-guide#use-the-prompt-box) and select an entry from the command menu. Entries with a terminal icon open in VS Code's integrated terminal.

This table lists some of the entries that let you customize Claude Code, with the VS Code extension version each requires:

| Entry | What you can do | Minimum version |
| :- | :- | :- |
| **Slash commands** | Browse, filter, and run commands such as `/usage` or [`/remote-control`](/docs/en/remote-control) | v2.1.257 |
| `/skills` | Change a [skill's visibility](/docs/en/skills#override-skill-visibility-from-settings) | v2.1.280 |
| **Instructions** | Open or create the [CLAUDE.md files](/docs/en/memory#claude-md-files) Claude reads | v2.1.274 |
| **Memory** | Turn [auto memory](/docs/en/memory#auto-memory) on or off. While it's on, read, edit, or delete saved memories | v2.1.274, or v2.1.275 to read, edit, or delete |
| **Output styles** | Pick an [output style](/docs/en/output-styles) or build a custom one | v2.1.257, or v2.1.261 to build |
| **Permissions** | View the session's Allow, Ask, and Deny [permission rules](/docs/en/permissions). Add or remove rules in your user, project, or local settings. You can't edit rules from other sources, such as managed settings or approvals made for this session only | v2.1.269 |
| **Hooks** | View the session's [hooks](/docs/en/hooks) by event. Add, edit, or remove hooks saved in your user, project, and local settings files. You can't edit hooks from other sources, such as managed settings or plugins | v2.1.269 |
| **Sandbox** | See whether Claude's Bash commands run [sandboxed](/docs/en/sandboxing), switch the sandbox mode, and add [excluded commands](/docs/en/settings-reference#sandbox-excludedcommands) | v2.1.280 |
| **Enable Remote Control for all sessions** | [Connect sessions to Remote Control automatically](/docs/en/remote-control#enable-remote-control-for-all-sessions). The change also applies to sessions already open in VS Code, and turning it off disconnects them | v2.1.203, or v2.1.261 for sessions in your other VS Code windows |

## VS Code commands and shortcuts

These tables list common commands, their keyboard shortcuts, and the VS Code extension version each requires. To run most commands by name, open the Command Palette with `Cmd+Shift+P` (Mac) or `Ctrl+Shift+P` (Windows/Linux), then type "Claude Code". If a shortcut requires Claude to be focused, run the **Focus Input** command from the editor to move focus to the [prompt box](/docs/en/vs-code-guide#use-the-prompt-box) before you press the shortcut.

### Commands to open and navigate Claude Code

These commands open Claude Code, move your focus, or change the view:

| Command | Shortcut | Description | Minimum version |
| :- | :- | :- | :- |
| Focus Input | `Cmd+Esc` (Mac) / `Alt+Y` (Windows) / `Ctrl+Esc` (Linux) | Toggle focus between editor and Claude | - |
| Open in New Tab | `Cmd+Shift+Esc` (Mac) / `Shift+Alt+Y` (Windows) / `Ctrl+Shift+Esc` (Linux) | Open a new conversation as an editor tab | - |
| Open in New Window | - | Open a new conversation in a separate window | - |
| Open in Side Bar | - | Open Claude in the sidebar. To prefill a new conversation on Claude Code v2.1.330 or later, bind a key to `claude-vscode.sidebar.open` with `"args": { "prompt": "Review this file" }` | - |
| Open in Terminal | - | Open Claude in [terminal mode](#switch-to-terminal-mode) | - |
| Focus Last Message | - | Move keyboard focus to the chat panel's newest message or a waiting permission prompt | v2.1.268 |
| Go to Previous Prompt, Go to Next Prompt | `Cmd+Option+Up`, `Cmd+Option+Down` (Mac) / `Ctrl+Alt+Up`, `Ctrl+Alt+Down` (Windows/Linux) | Scroll the conversation to your previous or next prompt. The shortcuts require Claude to be focused. Requires Claude Code v2.1.339 or later with the [**New Look** setting](#turn-the-new-look-on-or-off) on | v2.1.339 |
| Toggle Focus View | `Ctrl+Option+F` (Mac) / `Ctrl+Alt+F` (Windows/Linux) | Hide or show tool activity in the conversation. The shortcut requires a visible chat panel | v2.1.221 |

On Windows, `Alt+Y` and `Shift+Alt+Y` require extension version 2.1.335 or later. If your VS Code window on Windows is connected to WSL, an SSH host, or a dev container, use `Alt+Y` and `Shift+Alt+Y` there too.
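
The key binding described for **Open in Side Bar** goes in VS Code's `keybindings.json`, which you can open with **Preferences: Open Keyboard Shortcuts (JSON)**. In this sketch, the `ctrl+alt+r` key is an arbitrary choice; pick one that's free in your setup:

```jsonc
[
  {
    // Arbitrary example key.
    "key": "ctrl+alt+r",
    "command": "claude-vscode.sidebar.open",
    // Prefills a new conversation on Claude Code v2.1.330 or later.
    "args": { "prompt": "Review this file" }
  }
]
```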

### Commands for prompts and edits

These commands add to your prompt or act on Claude's edits:

| Command | Shortcut | Description | Minimum version |
| :- | :- | :- | :- |
| Insert @-Mention Reference | `Option+K` (Mac) / `Alt+K` (Windows/Linux) | Insert a reference to the current file and selection (requires editor to be focused) | - |
| Add Cell to Chat | - | Add a notebook cell, its text output or error, and an @-mention of the notebook to the prompt box | v2.1.331 |
| Resolve Merge Conflicts | - | Put a conflict-resolution request in the prompt box. Click this command's button in a conflicted file's **Editor Toolbar** or on Source Control's **Merge Changes** | v2.1.331 |
| `claude-vscode.toggleDictation` | `Cmd+D` (Mac) / `Ctrl+D` (Windows/Linux) | Start or stop [voice dictation](/docs/en/voice-dictation). The shortcut requires Claude to be focused. This command isn't in the Command Palette | - |
| Accept Change at Cursor | - | Accept the change at the cursor while [reviewing a proposed edit](/docs/en/vs-code-guide#review-a-proposed-edit) one change at a time | v2.1.275 |
| Reject Change at Cursor | - | Revert the change at the cursor while reviewing a proposed edit one change at a time | v2.1.275 |
| Review Session Changes | - | Open a read-only diff tab of the files Claude edited in this session. The tab omits some files, such as those changed only by shell commands. Not available in [terminal mode](#switch-to-terminal-mode). Requires Claude Code v2.1.334 or later | v2.1.334 |

### Commands for sessions, logs, and sign-out

These commands manage your sessions and the VS Code extension:

| Command | Shortcut | Description | Minimum version |
| :- | :- | :- | :- |
| New Session | `Cmd+N` (Mac) / `Ctrl+N` (Windows/Linux) | Start a new conversation. Requires Claude to be focused and `enableNewConversationShortcut` set to `true` | - |
| Reopen Closed Session | `Cmd+Shift+T` (Mac) / `Ctrl+Shift+T` (Windows/Linux) | Reopen the Claude session tab you last closed. If the last tab you closed was a file, the shortcut reopens that file | - |
| Next Session, Previous Session | - | Switch to the session below or above the current session in [Session history](/docs/en/vs-code-guide#resume-past-conversations). Requires Claude Code v2.1.339 or later with the [**New Look** setting](#turn-the-new-look-on-or-off) on | v2.1.339 |
| Rename Session Tab | - | Rename the session in the active Claude tab | v2.1.257 |
| Add Session Tab to Group | - | Add the session in the active Claude tab to a [session group](/docs/en/vs-code-guide#organize-sessions-into-groups) you pick or create | v2.1.257 |
| Mark Session as Unread | - | Mark the session in the active Claude tab as unread in the sessions list | v2.1.257 |
| Show Logs | - | View extension debug logs | - |
| Logout | - | Sign out of your Anthropic account | - |

## Use a screen reader

The chat panel works with screen readers without any setup, on VS Code extension version 2.1.236 or later. For the terminal interface, turn on the Claude Code CLI's separate [screen reader mode](/docs/en/accessibility).

Your screen reader announces these events in the chat panel:

* **Replies**: each reply once it's complete, with code blocks summarized as a line count
* **Requests**: permission prompts, questions from Claude, and plans ready for your review
* **Status changes**: for example, when Claude starts working, is ready for input, or queues your message
* **Errors and consent prompts**: errors in the conversation, the [usage-credits consent prompt](/docs/en/model-config#fable-and-usage-credits), and the [flagged-request prompt](/docs/en/model-config#ask-before-switching)

### Move through a conversation with a screen reader

You can move through the conversation in these ways:

* **Jump between turns**: use heading navigation. Each prompt and its reply has a hidden heading labeled with the prompt that started it.
* **Read at your own pace**: press `Tab` until focus reaches the conversation.
* **Go to the newest message or a waiting permission prompt**: run **Claude Code: Focus Last Message** from the Command Palette.

### Use the keyboard to change where an approval is saved

Some permission prompt options save your approval, and the option's label says where, such as "all projects" or "this session". To change that from the keyboard, focus the option and press the `Left` or `Right` arrow key. This requires Claude Code v2.1.268 or later.

## Connect the Claude Code CLI, scripts, and links to VS Code

You can connect the Claude Code CLI to VS Code or open a conversation from a script or link.

### VS Code extension vs. Claude Code CLI

Claude Code also comes as a command-line interface (CLI) that you run in a terminal. The VS Code extension and the CLI share your conversation history and [Claude Code settings](/docs/en/settings), so you can start a task in one and continue it in the other.

Some [commands](/docs/en/commands) and the [`!` shell shortcut](/docs/en/interactive-mode#shell-mode-with-prefix) are available only in the CLI. To use them, [run the CLI in VS Code's terminal](#run-cli-in-vs-code).

### Run the Claude Code CLI with VS Code

The VS Code extension's copy of Claude Code is for the chat panel and doesn't add the `claude` command to your terminal. To run `claude` in any terminal, including VS Code's, install the [standalone CLI](/docs/en/setup). If your shell still can't find the command, [verify your PATH](/docs/en/troubleshoot-install#verify-your-path).

When the CLI is connected to the extension, diffs open in the editor and Claude can read VS Code's errors and warnings. How you connect depends on the terminal:

* **VS Code's integrated terminal**: with the extension installed, open the terminal with `` Ctrl+` `` and run `claude`. The CLI connects automatically.
* **An external terminal**: run `claude` in the folder that's open in VS Code, type `/ide`, and select VS Code.

If you type `/ide` and see `No available IDEs detected`, check that the extension is installed and that the folder where you ran `claude` is open in VS Code.

#### Continue a chat panel conversation in the CLI

To continue a [chat panel](/docs/en/vs-code-guide#use-the-chat-panel) conversation in the CLI, run `claude --resume` in the folder where you started the conversation, then select the conversation.

#### Switch to terminal mode

You can have the [Claude icon](/docs/en/vs-code#get-started) in the editor open the CLI instead of the chat panel. To set this up, open the [**Use Terminal** setting](vscode://settings/claudeCode.useTerminal), or search VS Code's settings for `claudeCode.useTerminal`, and check the box. Terminal mode requires the [standalone CLI](/docs/en/setup).

### How the Claude Code CLI connects to VS Code

The CLI connects to VS Code through a local [MCP](/docs/en/mcp) server named `ide`, which the VS Code extension runs. You don't configure it, so it's hidden from `/mcp`. To review it, see [what the CLI sends](#editor-context-the-cli-sends) and [how the connection is secured](#ide-server-connection-security). If your organization allowlists MCP tools with a [`PreToolUse` hook](/docs/en/hooks#pretooluse), account for [this server's tools](#ide-server-tools) in the hook.

#### Editor context the CLI sends

While the CLI is connected, it sends your editor selection and the active file's path with each prompt. The CLI's transcript shows `⧉ Selected N lines from <file>` when a selection is included. You can limit what it sends:

* **All files**: turn off both the [**Attach Selection** and **Attach Open File** settings](/docs/en/vs-code-guide#keep-your-selection-and-open-file-out-of-your-messages).
* **Sensitive files**: to exclude a sensitive file such as `.env`, add a [`Read` deny rule](/docs/en/permissions#read-and-edit) for its path. Claude Code applies the rule to the selected text and the open-file notice on a best-effort basis.
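
A minimal sketch of the deny rule for `.env` in a Claude Code settings file, assuming the file is in the folder where you run `claude`. Check the permissions page for the path syntax that fits other locations:

```json
{
  "permissions": {
    "deny": [
      "Read(./.env)"
    ]
  }
}
```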

#### Connection security for the IDE MCP server

**Transport and authentication.** The server binds to `127.0.0.1` on a random port in the range 10000–65535, and the port is not configurable. The transport and the auth token work as follows:

* **Transport**: unencrypted `ws://`. Because the socket is loopback-only, any process that could capture the traffic can also read the token from the lock file, so TLS would not add protection.
* **Auth token**: each extension activation generates a fresh random auth token and writes it to a lock file at `~/.claude/ide/<port>.lock`. The CLI must present the token as the `X-Claude-Code-Ide-Authorization` header to connect.
* **Lock file permissions**: on macOS and Linux, the lock file has `0600` permissions, so only the user running VS Code can read it. If you start VS Code with `CLAUDE_CONFIG_DIR` in its environment, the lock file is written to `$CLAUDE_CONFIG_DIR/ide/` instead.
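
To spot-check the lock file permissions on macOS or Linux, you could list any lock file whose mode isn't `0600`. The `loose_locks` helper is a hypothetical name, and the sketch assumes your shell has the same `CLAUDE_CONFIG_DIR` value that VS Code was started with:

```bash
# Hypothetical helper: print each .lock file under a folder whose mode isn't exactly 0600.
loose_locks() {
  find "$1" -type f -name '*.lock' ! -perm 600
}

# Assumes this shell's CLAUDE_CONFIG_DIR matches VS Code's; falls back to ~/.claude.
ide_dir="${CLAUDE_CONFIG_DIR:-$HOME/.claude}/ide"

# Skip the check if the folder doesn't exist yet.
if [ -d "$ide_dir" ]; then
  loose_locks "$ide_dir"
fi
```

The check reads only file modes, so it doesn't print the auth token.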

#### Tools on the IDE MCP server

**Tools exposed to the model.** Only two of the server's tools are visible to the model. The CLI filters out the rest before the tool list reaches Claude.

| Tool name (as seen by hooks) | What it does | Read-only |
| - | - | - |
| `mcp__ide__getDiagnostics` | Returns language-server diagnostics: the errors and warnings in VS Code's Problems panel. Optionally scoped to one file. | Yes |
| `mcp__ide__executeCode` | Runs Python code in the active Jupyter notebook's kernel. You [confirm each run](#confirm-notebook-cell-runs). | No |

The `mcp__ide__executeCode` tool needs an active notebook, a Python kernel, and the Jupyter extension, `ms-toolsai.jupyter`.

#### Match the VS Code diagnostics tools in hooks and permission rules

Claude reads VS Code's errors and warnings with a different tool in the CLI and in the chat panel. To cover both in a hook or permission rule, name `mcp__ide__getDiagnostics` for the CLI and `mcp__claude-vscode__getDiagnostics` for the chat panel. The chat panel's tool requires Claude Code v2.1.285 or later.

This `~/.claude/settings.json` example blocks both diagnostics tools with [deny rules](/docs/en/permissions#mcp):

```json
{
  "permissions": {
    "deny": [
      "mcp__ide__getDiagnostics",
      "mcp__claude-vscode__getDiagnostics"
    ]
  }
}
```
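
A `PreToolUse` hook can name both tools in a single matcher. This sketch assumes that `|` separates alternative tool names in a matcher and that exit code 2 blocks the call; confirm both against the [hooks reference](/docs/en/hooks#pretooluse). The message text is only an example:

```json
{
  "hooks": {
    "PreToolUse": [
      {
        "matcher": "mcp__ide__getDiagnostics|mcp__claude-vscode__getDiagnostics",
        "hooks": [
          {
            "type": "command",
            "command": "echo 'VS Code diagnostics are blocked' >&2; exit 2"
          }
        ]
      }
    ]
  }
}
```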

#### Confirm Jupyter notebook cell runs

**Jupyter execution always asks first.** `mcp__ide__executeCode` can't run anything silently. Each call goes through these steps:

1. The code appears as a new cell at the end of the active notebook.
2. A Quick Pick menu asks you to select **Execute** or **Cancel**. If you cancel or press `Esc`, nothing runs.

The Quick Pick confirmation is separate from `PreToolUse` hooks. An allowlist entry for `mcp__ide__executeCode` lets Claude *propose* running a cell; the Quick Pick inside VS Code is what lets it *actually* run.

### Open a Claude Code tab from other tools

To open a Claude Code tab from a shell alias or script, open the URL `vscode://anthropic.claude-code/open`. The tab opens in the focused VS Code window, and VS Code starts first if it isn't running.

These commands open the URL from your shell:

> [tab] macOS
>
> ```bash theme={null}
> open "vscode://anthropic.claude-code/open"
> ```

> [tab] Linux
>
> ```bash theme={null}
> xdg-open "vscode://anthropic.claude-code/open"
> ```

> [tab] Windows PowerShell
>
> ```powershell theme={null}
> Start-Process "vscode://anthropic.claude-code/open"
> ```

> [tab] Windows CMD
>
> ```cmd theme={null}
> start "" "vscode://anthropic.claude-code/open"
> ```

The URL takes two optional query parameters:

| Parameter | Description |
| - | - |
| `prompt` | URL-encoded text to prefill in the prompt box. The prompt isn't submitted automatically. |
| `session` | [ID of a session](/docs/en/headless#continue-conversations) to resume, from the folder open in VS Code. If the session isn't found, a fresh conversation starts. |

For example, this URL opens a tab with "review my changes" in the prompt box:

```text
vscode://anthropic.claude-code/open?prompt=review%20my%20changes
```
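
To build the URL from arbitrary text in a script, encode the parameters first. In this sketch, `urlencode` and `claude_tab_url` are hypothetical helper names. For simplicity, `urlencode` percent-encodes every byte, which produces a longer but equivalent query string:

```bash
# Hypothetical helper: percent-encode every byte of the first argument.
urlencode() {
  printf '%s' "$1" | od -An -v -tx1 | tr -d '[:space:]' | sed 's/../%&/g'
}

# Hypothetical helper: print the open URL for a prompt and an optional session ID.
claude_tab_url() {
  url="vscode://anthropic.claude-code/open?prompt=$(urlencode "$1")"
  if [ -n "${2:-}" ]; then
    url="$url&session=$(urlencode "$2")"
  fi
  printf '%s\n' "$url"
}

claude_tab_url "review my changes"
```

Pass the result to your platform's opener, for example `open "$(claude_tab_url "review my changes")"` on macOS. Keep the quotes so the shell doesn't interpret `?` or `&`.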

### Share a plugin install link

To send someone straight to installing a specific [plugin](/docs/en/plugins/overview), give them the VS Code extension's `install-plugin` URL. Opening it launches or focuses VS Code, opens the chat panel, and opens the plugins dialog on that plugin's scope choice. Nothing installs until the person picks a scope. If the plugin's marketplace isn't configured in their Claude Code yet, the dialog first asks them to add it.

This example links to the `code-review` plugin in Anthropic's official marketplace. Replace the `plugin` and `marketplace` values with your plugin's:

```text
vscode://anthropic.claude-code/install-plugin?plugin=code-review&marketplace=anthropics/claude-plugins-official
```

The `install-plugin` URL takes these query parameters:

| Parameter | Description |
| - | - |
| `plugin` | The plugin's name as its marketplace lists it. Required. |
| `marketplace` | The marketplace's [source](/docs/en/plugins/install#add-a-marketplace): a GitHub `owner/repo`, an `https://` URL, or a git SSH address such as `git@github.com:owner/repo.git`. Defaults to `anthropics/claude-plugins-official` when omitted. |

If a link fails with `Invalid plugin installation URL`, check that you set the `marketplace` parameter to the marketplace's source, because the marketplace's name isn't accepted. To pin a marketplace outside the `anthropics` GitHub organization to a branch or tag, add `%23` and the branch or tag name to the end of the `marketplace` value.
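
This sketch builds a link with an optional pinned branch or tag. The `plugin_link` helper, the plugin `my-plugin`, the source `example-org/example-marketplace`, and the tag `v1.2.0` are hypothetical, and the values are assumed to need no further URL encoding:

```bash
# Hypothetical helper: print an install-plugin URL.
# Arguments: plugin name, marketplace source, optional branch or tag.
plugin_link() {
  marketplace="$2"
  if [ -n "${3:-}" ]; then
    # %23 is the URL-encoded form of "#".
    marketplace="${marketplace}%23$3"
  fi
  printf 'vscode://anthropic.claude-code/install-plugin?plugin=%s&marketplace=%s\n' \
    "$1" "$marketplace"
}

# Hypothetical plugin, marketplace source, and tag.
plugin_link my-plugin example-org/example-marketplace v1.2.0
```

The `#` has to be encoded because a literal `#` would start the URL's fragment and end the `marketplace` value.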

On GitHub, put the URL in a code block, because [the link renders as plain text](/docs/en/deep-links#the-link-renders-as-plain-text-instead-of-being-clickable) there.

## Disable or uninstall the VS Code extension

To turn the Claude Code extension off or remove it, open VS Code's Extensions view, select **Claude Code**, and choose an action:

* **Disable**: turn the extension off and keep it installed. To turn it off for the current workspace, select **Disable (Workspace)** from the **Disable** button's dropdown.
* **Uninstall**: remove the extension. Afterward, you can [remove the data it leaves](/docs/en/vs-code-troubleshooting#remove-leftover-data) and [keep the Claude Code CLI from reinstalling it](/docs/en/vs-code-troubleshooting#an-uninstalled-extension-comes-back).

## Related resources

* [CLI reference](/docs/en/cli-reference): commands and flags for `claude`
* [Launch sessions from links](/docs/en/deep-links): open a terminal session from a `claude-cli://` link