# Troubleshoot the VS Code extension
Source: https://code.claude.com/docs/en/vs-code-troubleshooting

Fix the Claude Code VS Code extension when you can't install it, start it, or sign in, or when a button, shortcut, or conversation is missing.

If the [VS Code extension](/docs/en/vs-code) isn't working, first update it in VS Code's Extensions view. Then open the Command Palette with `Cmd+Shift+P` (Mac) or `Ctrl+Shift+P` (Windows/Linux) and run **Developer: Reload Window**.

## Look up an error message

The following table links messages and symptoms to their fixes:

| What you see | Where to go |
| - | - |
| `API Error: 403 Request not allowed` after you sign in | [403 Forbidden after login](/docs/en/troubleshoot-install#403-forbidden-after-login) |
| `Not logged in · Please run /login` | [The chat panel asks you to sign in](#the-panel-asks-you-to-sign-in) |
| You're asked to sign in again after you already signed in | [Not logged in or token expired](/docs/en/troubleshoot-install#not-logged-in-or-token-expired) |
| A message that ends with `managed by your organization and must be completed in the terminal.` | [Sign in to a Claude apps gateway](/docs/en/vs-code#sign-in-to-a-claude-apps-gateway) |
| Cloud provider credentials work in your terminal but not in the VS Code extension | [Bedrock, Agent Platform, or Foundry credentials not loading](/docs/en/troubleshoot-install#bedrock-agent-platform-or-foundry-credentials-not-loading) |
| `SSL certificate verification failed` or `Self-signed certificate detected` | [SSL certificate errors](/docs/en/errors#ssl-certificate-errors) |
| `Claude Code process exited with code 1`, or another code | [Claude Code process exited with code N](/docs/en/errors#claude-code-process-exited-with-code-n) |
| `Claude Code didn’t finish starting in time` / `Claude Code did not finish starting` / `Subprocess initialization did not complete within 60000ms` | [Subprocess initialization did not complete within 60000ms](/docs/en/errors#subprocess-initialization-did-not-complete-within-60000ms) |
| `Could not locate the Claude CLI on PATH` | [Could not locate the Claude CLI on PATH](/docs/en/errors#could-not-locate-the-claude-cli-on-path) |
| `The connection to Claude Code ended. Your message may not have been processed` / `The connection to Claude Code ended before this message completed` | [The connection to Claude Code ended](/docs/en/errors#the-connection-to-claude-code-ended-before-this-message-completed) |
| `The Claude Code program for this computer, the <build> build, could not be found` / `Claude Code couldn’t start. The program for this computer, the <build> build, couldn’t be found` | [The Claude Code program for this computer could not be found](/docs/en/errors#the-claude-code-program-for-this-computer-could-not-be-found) |
| `Couldn’t set the model: Settings file is not valid JSON` / `Failed to set model: Settings file is not valid JSON` | [Fix a broken settings file](/docs/en/settings#fix-a-broken-settings-file) |
| A notice about removed invisible characters when you send a message | Nothing was sent. The cleaned text is back in the prompt box. See [Invisible characters in prompts](/docs/en/interactive-mode#invisible-characters-in-prompts) |
| `Removed 3 invisible characters from the pasted text`, or another count | The text went in without those characters. See [Invisible characters in prompts](/docs/en/interactive-mode#invisible-characters-in-prompts) |
| `The usage fix wasn’t fully sent. Open usage and try again.` after Remote Control connected | [Disconnect Remote Control](/docs/en/remote-control#check-connection-status), then try again |
| `Claude Code couldn’t load` | [The chat panel is blank or couldn't load](#the-chat-panel-is-blank-or-couldn’t-load) |
| `This session is still open somewhere else` | [A conversation is still open somewhere else](#the-conversation-is-still-open-somewhere-else) |
| `was not reopened` / `Something went wrong` | [A conversation freezes or was not reopened](#a-conversation-was-not-reopened) |
| `Dictation error:` / `Couldn’t load cloud sessions` / `Cloud sessions could not be loaded` behind a proxy | [Dictation or the Cloud tab fails behind a TLS-inspecting proxy](#dictation-or-the-web-tab-fails-behind-a-tls-inspecting-proxy) |
| `Feedback is turned off by your organization's policy or this environment's settings.` | [Feedback is turned off](#feedback-is-turned-off) |
| `claude` isn't found in VS Code's integrated terminal | [Run the Claude Code CLI with VS Code](/docs/en/vs-code-settings#run-cli-in-vs-code) |

## A button or command is missing

If you can't find a button or command, check whether it needs the [**New Look** setting](/docs/en/vs-code-settings#turn-the-new-look-on-or-off) or [changes with that setting](/docs/en/vs-code-settings#differences-with-new-look-off). Also update the VS Code extension in the Extensions view, because features and [commands](/docs/en/vs-code-settings#vs-code-commands-and-shortcuts) have minimum versions. The extension's version number matches the version of Claude Code it bundles.
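
To compare your installed version with a minimum from a terminal, you can use a minimal sketch like this one. It assumes that the `code` command is on your `PATH`, that your `sort` supports `-V`, and that the extension ID is `anthropic.claude-code`. The function names are hypothetical, and 2.1.309 is only an example minimum.

```bash
# Hypothetical helper: succeeds when version $1 is at least version $2.
# Assumes sort supports -V, which orders 2.1.99 before 2.1.309.
version_at_least() {
  [ "$(printf '%s\n%s\n' "$1" "$2" | sort -V | head -n 1)" = "$2" ]
}

# Hypothetical helper: prints the installed extension version.
# Assumes the extension ID is anthropic.claude-code.
claude_extension_version() {
  code --list-extensions --show-versions |
    grep -i '^anthropic\.claude-code@' | cut -d '@' -f 2
}

if command -v code >/dev/null 2>&1; then
  installed=$(claude_extension_version)
  if [ -z "$installed" ]; then
    echo "The extension isn't installed"
  elif version_at_least "$installed" 2.1.309; then
    echo "Version $installed is new enough"
  else
    echo "Version $installed is too old, so update the extension"
  fi
fi
```

Replace `2.1.309` with the minimum version for the feature you need.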

## Fix install, startup, and sign-in problems

These problems can keep you from installing the VS Code extension, opening the [chat panel](/docs/en/vs-code-guide#use-the-chat-panel), or starting a conversation.

### You can't install the VS Code extension

If an [install link](/docs/en/vs-code#install-the-extension) doesn't open your editor, allow your browser to open it when asked. You can also press `Cmd+Shift+X` (Mac) or `Ctrl+Shift+X` (Windows/Linux) in the editor and search for "Claude Code".

If the Claude Code extension isn't listed, download the `.vsix` file for your platform from [Open VSX](https://open-vsx.org/extension/Anthropic/claude-code). Then run **Extensions: Install from VSIX** from the Command Palette.
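
You can also install the file from a terminal. This sketch assumes that the `code` command is on your `PATH`. The `install_vsix` helper and the file name in the usage note are hypothetical.

```bash
# Print your operating system and CPU architecture to help pick the download.
uname -s -m

# Hypothetical helper: installs the .vsix file at path $1.
# Assumes the code command is on PATH.
install_vsix() {
  if [ ! -f "$1" ]; then
    echo "No such file: $1" >&2
    return 1
  fi
  code --install-extension "$1"
}
```

For example, run `install_vsix ~/Downloads/claude-code.vsix` with the name of the file you downloaded, then reload the window.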

### Claude icon not visible

If you don't see the [Claude icon](/docs/en/vs-code#get-started) at the top right of the editor or in the Activity Bar on the left, try these checks:

* **Open a file**: the editor's icon appears while a file is open
* **Check workspace trust**: the VS Code extension doesn't work in [Restricted Mode](https://code.visualstudio.com/docs/editor/workspace-trust). If you trust the folder, run **Workspaces: Manage Workspace Trust** from the Command Palette and mark it as trusted.
* **Check your VS Code version**: open VS Code's **About** dialog and confirm it's 1.94.0 or later
* **Check for conflicts**: temporarily turn off other AI extensions
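
The version check can also run from a terminal. This minimal sketch assumes that the `code` command is on your `PATH` and that your `sort` supports `-V`. The `vscode_is_supported` helper is hypothetical.

```bash
# Hypothetical helper: succeeds when VS Code is 1.94.0 or later.
# Assumes code is on PATH and sort supports -V.
vscode_is_supported() {
  minimum=1.94.0
  # The first line of the output is the version number.
  current=$(code --version | head -n 1)
  [ "$(printf '%s\n%s\n' "$current" "$minimum" | sort -V | head -n 1)" = "$minimum" ]
}

if command -v code >/dev/null 2>&1; then
  if vscode_is_supported; then
    echo "VS Code version is supported"
  else
    echo "Update VS Code to 1.94.0 or later"
  fi
fi
```

To test for a conflict, `code --new-window --disable-extension example.other-ai .` opens a window with one extension turned off. Replace the hypothetical `example.other-ai` with the ID of the extension you suspect.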

You can also [open the chat panel from the Status Bar or Command Palette](/docs/en/vs-code-guide#other-ways-to-open-claude-code).

### The chat panel is blank or couldn't load

If the chat panel opens empty, update the VS Code extension to version 2.1.309 or later and run **Developer: Reload Window** from the Command Palette. If you then see a `Claude Code couldn’t load` notice, follow the steps in the notice.

If the chat panel still doesn't load, run **Claude Code: Show Logs** from the Command Palette and copy the log. Remove anything private from it, then [report the issue](https://github.com/anthropics/claude-code/issues) on the public tracker.
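
A filter can handle a first pass over the log. This sketch masks your home directory, email addresses, bearer tokens, and strings that start with `sk-ant-`, which it assumes is the API key prefix. The `redact_log` helper and its patterns are assumptions, not a complete list of private data.

```bash
# Hypothetical helper: reads a log on stdin and prints a masked copy.
# Assumes API keys start with sk-ant- and $HOME has no regex special characters.
redact_log() {
  sed -E \
    -e "s|$HOME|~|g" \
    -e 's/sk-ant-[A-Za-z0-9_-]+/[REDACTED_KEY]/g' \
    -e 's/[A-Za-z0-9._%+-]+@[A-Za-z0-9.-]+\.[A-Za-z]+/[REDACTED_EMAIL]/g' \
    -e 's/(Bearer )[^[:space:]"]+/\1[REDACTED_TOKEN]/g'
}
```

For example, save the log to a file and run `redact_log < claude.log > claude-redacted.log`, where both file names are placeholders. Read the result before you post it, because project names and code can remain.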

### The chat panel asks you to sign in

If the chat panel unexpectedly asks you to sign in, the fix depends on which case applies:

* **You see `Not logged in · Please run /login`**: sign in on the screen that opens automatically. If no screen opens, run **Developer: Reload Window** from the Command Palette.
* **You set `ANTHROPIC_API_KEY` in your shell**: sign in with your Claude account. To use the key instead, follow these steps:
  1. Install the [standalone CLI](/docs/en/setup).
  2. Run `claude` in that shell and [approve the key](/docs/en/authentication#authentication-precedence).
  3. Quit VS Code and start it from that shell with `code .` so it inherits the variable.
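
VS Code inherits only variables that your shell exports. This minimal sketch checks for that before it starts VS Code, without printing the key. It assumes that the `code` command is on your `PATH`, and the `open_vscode_with_key` helper is hypothetical.

```bash
# Hypothetical helper: opens the current folder only if the key is exported.
# Assumes the code command is on PATH.
open_vscode_with_key() {
  # printenv is a child process, so it sees only exported variables.
  if [ -z "$(printenv ANTHROPIC_API_KEY)" ]; then
    echo "ANTHROPIC_API_KEY isn't exported in this shell" >&2
    return 1
  fi
  code .
}
```

If the check fails but the variable is set in your shell, run `export ANTHROPIC_API_KEY` and try again.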

### Claude doesn't respond

If Claude doesn't respond to a prompt, install the [standalone CLI](/docs/en/setup) and run `claude` in your terminal to look for a more detailed error. Then [report the problem](#report-a-problem).

## Fix session problems

These problems appear when you resume a conversation, reload the window, or run [subagents](/docs/en/sub-agents). For a conversation you can't find, see [Find a missing session](/docs/en/vs-code-guide#find-a-missing-session).

### A conversation is still open somewhere else

If you see `This session is still open somewhere else` in place of the prompt box, another Claude Code process has the conversation open. Using a conversation in two places can mix up its messages, so make sure the other process has ended before you click **Open here anyway**:

* **You have it open elsewhere**: exit `claude` in the terminal where it's running, or close the conversation in the other VS Code window.
* **You have nothing else open**: wait about 10 minutes. A process from before the VS Code extension restarted usually ends within that time.
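
To see whether another process is still running on macOS or Linux, you can list candidates with a sketch like this one. It assumes that the process runs under the name `claude`, and the `filter_claude_processes` helper is hypothetical.

```bash
# Hypothetical helper: keeps lines where claude appears as a whole word or
# as the last part of a path. Assumes the executable is named claude.
filter_claude_processes() {
  grep -E '(^|[ /])claude( |$)'
}

# Columns: process ID, time since start, and command line.
ps -A -o pid= -o etime= -o args= | filter_claude_processes ||
  echo "No matching process"
```

The list doesn't show which conversation each process has open, and it can include processes for your other open conversations.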

### A resumed conversation is blank at first

When you [resume a past conversation](/docs/en/vs-code-guide#resume-past-conversations) or one [comes back after a reload](/docs/en/vs-code-guide#continue-conversations-after-a-reload), its messages can stay blank while the conversation's Claude Code process starts. After about a second, `Waiting for your plugins…` or `Starting Claude Code…` appears in the empty space.

Wait for the messages. They appear once the process is ready, or after 20 seconds if starting takes longer.

### A conversation freezes or was not reopened

If you see `was not reopened` in a notice after a reload, the conversation failed to finish opening twice in a row, so a new chat opened. The conversation is unchanged. To try again, click **Open it anyway**.

If the chat panel freezes or shows `Something went wrong` while a conversation loads, run **Developer: Reload Window** from the Command Palette. On VS Code extension version 2.1.301 or later, a new chat opens after the conversation fails to load twice.

### Plan mode is off after you resume

If [plan mode](/docs/en/vs-code-guide#review-a-plan) is off after you resume a conversation and you want to keep planning, [switch the permission mode](/docs/en/vs-code-guide#switch-permission-modes) to **Plan** before you send your next message.

When you resume a conversation that ended in plan mode, Claude Code v2.1.246 or later restores plan mode. In the following cases, it does so only if you switched to plan mode in version 2.1.335 or later of the VS Code extension:

* The extension [chooses the starting permission mode](/docs/en/permission-modes#switch-permission-modes) from the `claudeCode.initialPermissionMode` setting or from the permission mode you selected in an earlier conversation
* You configured the `claudeCode.claudeProcessWrapper` setting
* A [deny rule](/docs/en/permissions#manage-permissions) removes the [`ExitPlanMode`](/docs/en/tools-reference) tool
* The [`permissions.denyInsteadOfPrompting`](/docs/en/settings-reference#permissions-denyinsteadofprompting) setting is on
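
To check whether one of these settings appears in your configuration, you can search the usual settings files. This sketch assumes default file locations on Linux and macOS, and the `find_plan_mode_settings` helper is hypothetical.

```bash
# Hypothetical helper: prints matching lines from each file that exists.
find_plan_mode_settings() {
  pattern='claudeCode\.initialPermissionMode|claudeCode\.claudeProcessWrapper|ExitPlanMode|denyInsteadOfPrompting'
  for file in "$@"; do
    if [ -f "$file" ]; then
      # grep exits nonzero when nothing matches, which is fine here.
      grep -HnE "$pattern" "$file" || true
    fi
  done
}

# Assumes default locations for user and project settings.
find_plan_mode_settings \
  "$HOME/.config/Code/User/settings.json" \
  "$HOME/Library/Application Support/Code/User/settings.json" \
  "$HOME/.claude/settings.json" \
  .claude/settings.json
```

A match shows only that the name appears in the file, so read the line to see its value. The search can't detect a permission mode you selected in an earlier conversation.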

### Run in background is missing under a subagent

The **Run in background** action appears as soon as Claude starts waiting for a [subagent](/docs/en/sub-agents#run-subagents-in-foreground-or-background) that it spawned from the main conversation. Under a command, the action appears after about two seconds.

By default in VS Code, most subagents don't show this action. To see why for one subagent, check which agent it branches from in the [agent map](/docs/en/vs-code-guide#monitor-background-processes):

* **The main agent**: the subagent started in the background, so Claude isn't waiting for it and you can keep working as you are. To have Claude wait for subagents instead, see [Let Claude wait for a subagent](/docs/en/sub-agents#let-claude-wait-for-a-subagent).
* **Another subagent**: the action appears only for subagents the main agent spawned. To end a [nested subagent](/docs/en/sub-agents#let-subagents-spawn-their-own-subagents) early, click its row in the map, then click **Stop agent** on its card. A subagent waiting for it then continues.

## Claude can't see your terminal commands or open tabs

If Claude can't [see your terminal commands or open tabs](/docs/en/vs-code-guide#let-claude-read-your-terminal-commands-and-open-tabs) from the chat panel, check for these common causes:

* **No shell integration**: Claude looks up commands through VS Code's [shell integration](https://code.visualstudio.com/docs/terminal/shell-integration), which isn't available in Command Prompt or in Windows PowerShell under its default execution policy. For terminals without it, [include the output with `@terminal`](/docs/en/vs-code-guide#add-context-to-a-prompt).
* **Attach Open File is off**: Claude can't list your tabs while the [Attach Open File setting](/docs/en/vs-code-guide#keep-your-selection-and-open-file-out-of-your-messages) is off
* **You use a third-party provider or turned off telemetry**: terminal and tab access is unavailable on Amazon Bedrock and in [other sessions that skip feature flags](/docs/en/env-vars#features-that-need-feature-flag-fetching)
* **A process wrapper is set**: terminal and tab access is unavailable when you set the [`claudeProcessWrapper` extension setting](/docs/en/vs-code-settings#startup-settings)
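
If you use bash and shell integration doesn't load on its own, you can try loading it from `~/.bashrc`. This sketch follows the manual setup in VS Code's shell integration documentation and assumes that the `code` command is on your `PATH`. The `in_vscode_terminal` helper is hypothetical.

```bash
# Hypothetical helper: succeeds inside VS Code's integrated terminal,
# which sets TERM_PROGRAM to vscode.
in_vscode_terminal() {
  [ "${TERM_PROGRAM:-}" = "vscode" ]
}

# Source the script at the top level so its variables stay global.
# Assumes the code command is on PATH.
if in_vscode_terminal; then
  . "$(code --locate-shell-integration-path bash)"
fi
```

Open a new terminal after you save the file so the change takes effect.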

## Fix keyboard shortcuts

A shortcut can fail when your operating system or Claude Code already uses its keys.

### Cmd+Esc does nothing on macOS

On macOS Tahoe and later, the system's Game Overlay uses `Cmd+Esc` by default, so VS Code doesn't receive it. To free the shortcut, go to **System Settings > Keyboard > Keyboard Shortcuts > Game Controllers** and uncheck **Game Overlay**.

Alternatively, rebind the VS Code extension to a different key: open the VS Code [Keyboard Shortcuts editor](https://code.visualstudio.com/docs/configure/keybindings) (`Cmd+K Cmd+S`), search for `Claude Code: Focus Input`, and assign a new binding. If the command appears more than once in the results, assign the same keybinding to each row.

### Ctrl+J adds a new line in the prompt box

To stop `Ctrl+J` from adding a line, [unbind the key](/docs/en/keybindings#unbind-default-shortcuts) in `~/.claude/keybindings.json`, then run **Developer: Reload Window** from the Command Palette. This requires VS Code extension version 2.1.309 or later. If you set the [`CLAUDE_CONFIG_DIR`](/docs/en/env-vars) variable, `keybindings.json` is in that directory instead.

If you already have the file, add the `"ctrl+j": null` line to the `bindings` object of the entry whose `context` field is `Chat`. If the file has no `Chat` entry, add one.

This example is a whole `keybindings.json` file that unbinds `Ctrl+J`:

```json
{
  "bindings": [
    {
      "context": "Chat",
      "bindings": {
        "ctrl+j": null
      }
    }
  ]
}
```
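
If you don't have the file yet, this sketch creates it in the right directory and refuses to overwrite an existing one. It assumes that your shell has the same `CLAUDE_CONFIG_DIR` value that the extension uses, and the `unbind_ctrl_j` helper is hypothetical.

```bash
# Hypothetical helper: creates keybindings.json only when it doesn't exist.
# Assumes CLAUDE_CONFIG_DIR here matches the value the extension sees.
unbind_ctrl_j() {
  dir="${CLAUDE_CONFIG_DIR:-$HOME/.claude}"
  file="$dir/keybindings.json"
  if [ -e "$file" ]; then
    echo "$file already exists, so edit it by hand" >&2
    return 1
  fi
  mkdir -p "$dir"
  printf '%s\n' '{"bindings":[{"context":"Chat","bindings":{"ctrl+j":null}}]}' > "$file"
  echo "Wrote $file"
}
```

Run `unbind_ctrl_j`, then reload the window.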

If `Ctrl+J` still adds a line, run **Claude Code: Show Logs**. If the log includes `Ctrl+J in the chat input still inserts a newline`, fix the problem that message names.

## Dictation or the Cloud tab fails behind a TLS-inspecting proxy

If your network's proxy inspects TLS traffic, [voice dictation](/docs/en/voice-dictation) and the [**Cloud** tab](/docs/en/vs-code-guide#resume-cloud-sessions-from-claude-ai) can fail until Claude Code trusts the proxy's certificate. You see messages such as these:

* **Dictation**: `Dictation error: Couldn’t connect to the speech service`, or `Dictation error: WebSocket error:` on earlier versions. To confirm the cause, run **Claude Code: Show Logs** from the Command Palette. Check the newest `WebSocket error` line for a certificate error such as `unable to get local issuer certificate`.
* **Cloud tab**: `Couldn’t load cloud sessions`, `Cloud sessions could not be loaded`, or `Cloud sessions could not be read right now`. You might also see `Your organization's policy could not be checked`. Earlier versions show `Remote server is not connected`.
* **Extension log**, which **Claude Code: Show Logs** opens: `an authority that Claude Code does not trust`

To trust the certificate, follow these steps with VS Code extension version 2.1.307 or later:

**1. Get the certificate**

Ask your IT team for the proxy's root CA certificate as a PEM file.

**2. Point Claude Code at the certificate**

In the `env` block of `~/.claude/settings.json`, set the [`NODE_EXTRA_CA_CERTS`](/docs/en/network-config#custom-ca-certificates) variable to the file's full path, without `~`. On Windows, double each backslash, as in `C:\\certs\\example-ca.pem`.

If your window is connected to WSL, an SSH host, or a dev container, put the certificate file and the setting on that system.

This example sets the variable to a Linux path:

```json ~/.claude/settings.json
{
  "env": {
    "NODE_EXTRA_CA_CERTS": "/etc/ssl/certs/example-ca.pem"
  }
}
```
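
Before you reload, you can check the path for common mistakes. This minimal sketch, for macOS and Linux paths, confirms that the path is absolute, the file is readable, and it contains a PEM certificate header. The `check_ca_file` helper is hypothetical and doesn't confirm that the certificate is the right one.

```bash
# Hypothetical helper: basic checks on the path in $1.
# Assumes a macOS or Linux path.
check_ca_file() {
  case "$1" in
    /*) ;;
    *) echo "Use a full path that starts with /, without ~" >&2; return 1 ;;
  esac
  if [ ! -r "$1" ]; then
    echo "Can't read $1" >&2
    return 1
  fi
  if ! grep -q -e '-----BEGIN CERTIFICATE-----' "$1"; then
    echo "$1 has no PEM certificate header" >&2
    return 1
  fi
  echo "Found a readable PEM file: $1"
}
```

Quote the path, as in `check_ca_file '/etc/ssl/certs/example-ca.pem'`, so your shell doesn't expand `~` and hide that mistake. If OpenSSL is installed, `openssl x509 -in /etc/ssl/certs/example-ca.pem -noout -subject -enddate` shows the first certificate's subject and expiry date.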

**3. Try again**

Run **Developer: Reload Window**, then start a recording or open the [**Cloud** tab](/docs/en/vs-code-guide#resume-cloud-sessions-from-claude-ai). Click **Reconnect** if it appears.

If the error returns, run **Claude Code: Show Logs** and search for `NODE_EXTRA_CA_CERTS`. If Claude Code can't use the certificate file, the matching line gives the reason.

## Math in a response shows as code instead of an equation

If a response shows LaTeX code such as `\frac{a}{b}` instead of an equation, check that the VS Code extension is version 2.1.301 or later. Then ask Claude to send the formula again by itself as a `$$` block.
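
As a rough illustration, a formula sent by itself as a `$$` block would look like this in the response text, assuming each `$$` delimiter sits on its own line:

```latex
$$
\frac{a}{b}
$$
```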

## VS Code extension returns after an uninstall

The [Claude Code CLI](/docs/en/vs-code-settings#run-cli-in-vs-code) reinstalls the VS Code extension when you run `/ide` from an external terminal while VS Code is running. Before v2.1.318, starting `claude` in the integrated terminal also reinstalled it.

To stop the CLI from reinstalling the extension, set the [`autoInstallIdeExtension`](/docs/en/settings-reference#autoinstallideextension) key to `false` in `~/.claude.json`, then [uninstall the extension](/docs/en/vs-code-settings#uninstall-the-extension) again.
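
This minimal sketch shows the key, assuming it goes at the top level of the file. If `~/.claude.json` already has other keys, add the line next to them instead of replacing the file.

```json ~/.claude.json
{
  "autoInstallIdeExtension": false
}
```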

## Remove data after you uninstall the VS Code extension

Uninstalling the extension leaves Claude Code's data on your computer, including:

* Sessions in `~/.claude/projects`, which the CLI also reads. To delete one project's sessions and related local data, run [`claude purge`](/docs/en/claude-directory#clear-local-data), which needs the [standalone CLI](/docs/en/setup).
* Settings in `~/.claude/settings.json`, which the CLI also reads. To remove a setting, delete its key from that file.
* `claudeCode.*` settings in your VS Code user settings. To remove them, run **Preferences: Open User Settings (JSON)** from the Command Palette and delete the `claudeCode.*` lines.
* Your saved [login](/docs/en/authentication#credential-management), which the CLI also uses. To remove it, type `/logout` in the prompt box before you uninstall, or run `claude auth logout` from the standalone CLI at any time. When you log out, you also lose saved MCP server logins and plugin secrets.
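
To see what remains before you delete anything, you can run a read-only check. This sketch assumes default file locations on Linux and macOS and doesn't cover your saved login. The `list_leftover_data` helper is hypothetical.

```bash
# Hypothetical helper: reports leftover data without changing it.
# Assumes default locations on Linux and macOS.
list_leftover_data() {
  # Print the size of each Claude Code path that exists.
  for item in "$HOME/.claude/projects" "$HOME/.claude/settings.json"; do
    if [ -e "$item" ]; then
      du -sh "$item"
    fi
  done
  # Print the claudeCode.* lines in VS Code user settings.
  for settings in \
    "$HOME/.config/Code/User/settings.json" \
    "$HOME/Library/Application Support/Code/User/settings.json"; do
    if [ -f "$settings" ]; then
      grep -Hn '"claudeCode\.' "$settings" || true
    fi
  done
}

list_leftover_data
```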

To remove your [bookmarks](/docs/en/vs-code-guide#work-with-responses) and each session's saved permission mode, delete the extension's storage directory for your platform.

These commands delete the directory for a local VS Code window:

> [tab] macOS
>
> ```bash theme={null}
> rm -rf ~/Library/"Application Support"/Code/User/globalStorage/anthropic.claude-code
> ```

> [tab] Linux
>
> ```bash theme={null}
> rm -rf ~/.config/Code/User/globalStorage/anthropic.claude-code
> ```

> [tab] Windows PowerShell
>
> ```powershell theme={null}
> Remove-Item -Recurse -Force "$env:APPDATA\Code\User\globalStorage\anthropic.claude-code"
> ```

## Report a problem

To report a bug, click `/` in the prompt box, then click **Report a problem** in the [command menu](/docs/en/vs-code-settings#command-menu). You can also type `/bug` or `/feedback` with an optional description that prefills the report. If you're signed in to Anthropic on a first-party connection, Claude Code sends the report to Anthropic when you submit it. This requires Claude Code v2.1.229 or later.

On a third-party provider, or without Anthropic credentials, nothing is sent, and the report dialog says so before you write. With Claude Code v2.1.284 or later, submitting saves the report as a [local archive under `~/.claude/feedback-bundles/`](/docs/en/data-usage#telemetry-services) with known API key and token patterns redacted. Send the archive to your Anthropic account representative or attach it to a support request.
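
To find the archive you just saved, you can print the most recently modified entry in that directory. This sketch assumes the default location and that the newest entry is your report. The `newest_feedback_bundle` helper is hypothetical.

```bash
# Hypothetical helper: prints the path of the most recently modified entry.
# Assumes the default directory and file names without line breaks.
newest_feedback_bundle() {
  dir="$HOME/.claude/feedback-bundles"
  name=$(ls -t "$dir" 2>/dev/null | head -n 1)
  if [ -z "$name" ]; then
    echo "No archives in $dir" >&2
    return 1
  fi
  echo "$dir/$name"
}
```

Because redaction covers only known patterns, look through the archive before you send it.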

### Feedback is turned off

If your organization's policy turns product feedback off, **Report a problem** doesn't appear in the [command menu](/docs/en/vs-code-settings#command-menu). The `/bug` and `/feedback` commands show a `Feedback is turned off by your organization's policy or this environment's settings.` notice instead of opening the report. With Claude Code v2.1.284 or later, setting the `DISABLE_FEEDBACK_COMMAND` or `CLAUDE_CODE_DISABLE_NONESSENTIAL_TRAFFIC` environment variable also turns feedback off, and trying to open the report shows the same notice.
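
To look for either variable, you can check your environment and your user settings file. This sketch assumes that you run it in a shell with the same environment as VS Code and that the settings file is in its default location. The `find_feedback_variables` helper is hypothetical, and it can't see your organization's policy.

```bash
# Hypothetical helper: prints where each variable name was found.
# Assumes this shell matches VS Code's environment.
find_feedback_variables() {
  for name in DISABLE_FEEDBACK_COMMAND CLAUDE_CODE_DISABLE_NONESSENTIAL_TRAFFIC; do
    if printenv "$name" >/dev/null; then
      echo "environment: $name"
    fi
    # -s hides the error when the settings file doesn't exist.
    if grep -qs "\"$name\"" "$HOME/.claude/settings.json"; then
      echo "settings.json: $name"
    fi
  done
}

find_feedback_variables
```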

## Related resources

* [Troubleshoot installation and login](/docs/en/troubleshoot-install): install and sign-in errors
* [Error reference](/docs/en/errors): other error messages
* [GitHub issues](https://github.com/anthropics/claude-code/issues): search for or file a bug