# Get started with Claude Code in the cloud
Source: https://code.claude.com/docs/en/web-quickstart

Run Claude Code in the cloud from your browser or phone. Connect a GitHub repository, submit a task, and review the PR without local setup.

> [!NOTE]
>
> Cloud sessions are available on Pro, Max, Ultra, and Team plans, and for Enterprise users with [a seat that includes Claude Code](https://support.claude.com/en/articles/11845131-use-claude-code-with-your-team-or-enterprise-plan).

A cloud session runs Claude Code on cloud infrastructure, Anthropic-managed by default. This quickstart starts one from [claude.ai/code](https://claude.ai/code) in your browser. You can also start one from the Claude mobile app, the Desktop app, or your terminal with `claude --cloud`.

Claude clones the [GitHub repository](#connect-github) you select into an isolated virtual machine, makes changes, and pushes a branch for you to review. Sessions persist across devices, so a task you start on your laptop is ready to review from your phone later. Each session counts toward your plan's usage limits alongside the rest of your Claude and Claude Code usage, and there's no separate charge for the cloud VM.

Cloud sessions work well for:

* **Parallel tasks**: run several independent tasks at once, each in its own session and branch, without managing multiple worktrees
* **Repos you don't have locally**: Claude clones the repo fresh every session, so you don't need it checked out
* **Tasks that don't need frequent steering**: submit a well-defined task, do something else, and review the result when Claude is done
* **Code questions and exploration**: understand a codebase or trace how a feature is implemented without a local checkout

For work that needs your local config, tools, or environment, running Claude Code locally or using [Remote Control](/docs/en/remote-control) is a better fit.

## How sessions run

The steps below describe Anthropic-hosted sessions. In a [self-hosted environment](/docs/en/self-hosted-environments), the clone and everything after it run on your organization's own runners, where network boundaries, setup, and push behavior are operator-configured. When you submit a task:

1. **Clone and prepare**: your repository is cloned to an Anthropic-managed VM, and your [setup script](/docs/en/cloud-environments#setup-scripts) runs if configured.
2. **Configure network**: internet access is set based on your environment's [access level](/docs/en/cloud-environments#access-levels).
3. **Work**: Claude analyzes code, makes changes, runs tests, and checks its work. You can watch and steer throughout, or step away and come back when it's done.
4. **Push the branch**: when Claude reaches a stopping point, it pushes its branch to GitHub. You review the diff, leave inline comments, create a PR, or send another message to keep going.

PR creation and further edits all happen within the same conversation.
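
Because the result is an ordinary branch on GitHub, you can also inspect it from a local clone if you have one. A minimal sketch, assuming your remote is named `origin`; the `review_branch` helper is hypothetical, and you pass it the base branch and the branch Claude pushed:

```bash
# Hypothetical helper: summarize a pushed session branch against its base.
# Assumes the GitHub remote is named "origin".
review_branch() {
  local base="$1" branch="$2"
  git fetch origin "$base" "$branch" || return 1
  # Two dots: commits on the branch that aren't on the base.
  git log --oneline "origin/$base..origin/$branch"
  # Three dots: diff from the merge base, so later commits on the base are ignored.
  git diff --stat "origin/$base...origin/$branch"
}
```

For example, run `review_branch main BRANCH`, replacing `BRANCH` with the name of the branch Claude pushed.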

## Compare ways to run Claude Code

Claude Code works the same way wherever you run it. What changes is where the session runs, whether your local configuration is available, and which permission modes and network access you get:

| | Cloud session | Local session | Local session with [Remote Control](/docs/en/remote-control) |
| :- | :- | :- | :- |
| **Code runs on** | Cloud VM, Anthropic-managed by default | Your machine | Your machine |
| **You start it from** | claude.ai/code, the Claude mobile app, the Desktop app with **Cloud** selected, or `claude --cloud` | Your terminal, your IDE, or the Desktop app with **Local** selected | Your terminal, the VS Code extension, the Desktop app, or [your phone or browser](/docs/en/remote-control#start-a-new-session-from-your-phone-or-browser) |
| **You chat from** | claude.ai, the mobile app, or the Desktop app | Where you started it | claude.ai or the mobile app, as well as where you started it |
| **Uses your local config** | No, repo only | Yes | Yes |
| **Requires GitHub** | Yes for a GitHub repository, unless `--cloud` [bundles your local repo](/docs/en/claude-code-on-the-web#send-local-repositories-without-github) | No | No |
| **Keeps running if you disconnect** | Yes | No | While the session stays open on your machine |
| **[Permission modes](/docs/en/permission-modes)** | Accept edits, Plan, Auto | All modes in the terminal; see [Switch permission modes](/docs/en/permission-modes#switch-permission-modes) for the IDE and Desktop app | Manual, Accept edits, Plan, or Auto from claude.ai and the mobile app |
| **Network access** | Configurable per environment | Your machine's network | Your machine's network |

See the [terminal quickstart](/docs/en/quickstart), [Desktop app](/docs/en/desktop), or [Remote Control](/docs/en/remote-control) docs to set up local sessions.

## Connect GitHub

Connecting GitHub is a one-time step. If you already use the GitHub CLI, you can [do this from your terminal](#connect-from-your-terminal) instead of the browser.

> [!NOTE]
>
> On Team and Enterprise plans, connecting github.com in the browser works only after an [Owner](/docs/en/server-managed-settings#access-control) of your Claude organization turns on the GitHub connector at [**Organization settings > Connectors**](https://claude.ai/admin-settings/connectors). Until then, you might see "GitHub access is required for Claude Code cloud sessions" instead of a sign-in button. After the connector is on, reload [claude.ai/code](https://claude.ai/code).

When you connect GitHub in the browser, Claude can also link the GitHub accounts you own to your Claude organization, if they have the [Claude GitHub App](https://github.com/apps/claude) installed. On Team and Enterprise plans, Owners of your Claude organization can [see the linked accounts](/docs/en/admin-setup#connected-github-accounts), including your personal GitHub account.

Follow these steps to connect GitHub in the browser:

**1. Visit claude.ai/code**

Go to [claude.ai/code](https://claude.ai/code) and sign in with your claude.ai account.

**2. Sign in with GitHub**

When claude.ai/code asks you to connect GitHub, continue to GitHub and approve the authorization request.

**3. Install the Claude GitHub App**

A session can clone any public repository. To work in private repositories, [install the Claude GitHub App](https://github.com/apps/claude/installations/new) on each GitHub account or organization that owns them. A GitHub organization owner may need to approve the installation.

If claude.ai/code asks you to install the app and you'd rather do it later, click the **Skip** button.

**4. Set up your Default environment**

A [cloud environment](/docs/en/cloud-environments) is the saved configuration that controls what network access Claude has during sessions and what runs when a session starts. What happens after you connect GitHub depends on your plan:

* **Pro, Max, and Ultra**: you get an environment named **Default** automatically.
* **Team and Enterprise**: in some organizations, claude.ai/code creates **Default** for you. If you see a **Create your first cloud environment** form instead, keep the prefilled name and network access and click the **Create & finish** button to create the **Default** environment.

**Default** uses [**Limited** network access](/docs/en/cloud-environments#access-levels): sessions reach [common package registries](/docs/en/cloud-environments#default-allowed-domains) and other allowlisted domains. See [Installed tools](/docs/en/cloud-environments#installed-tools) for what's available without any configuration.

For a first project, the **Default** environment works as is. To change its network access, add environment variables, or run a [setup script](/docs/en/cloud-environments#setup-scripts) before sessions start, [edit it or create additional environments](/docs/en/cloud-environments#configure-your-environment).

### Connect from your terminal

If you already use the GitHub CLI (`gh`), you can connect GitHub for cloud sessions from your terminal. This requires the [Claude Code CLI](/docs/en/quickstart). On Team and Enterprise plans, `/web-setup` is available only after an Owner turns on [Quick setup](/docs/en/claude-code-on-the-web#quick-setup-for-team-and-enterprise).

When you confirm the `/web-setup` prompt, Claude Code sends your `gh` token to Anthropic. Anthropic stores it encrypted with your claude.ai account, and your cloud sessions use it for GitHub access until it expires or you [remove it](#remove-the-web-setup-token). A cloud session you start yourself can then access any repository that token can access, without the Claude GitHub App.

If you already connected GitHub in the browser, `/web-setup` warns you that continuing replaces that connection for your cloud sessions.

> [!NOTE]
>
> Organizations with [Zero Data Retention](/docs/en/zero-data-retention) enabled can't use `/web-setup` or other cloud session features. Organizations that use [customer-managed encryption keys](https://platform.claude.com/docs/en/manage-claude/cmek) (CMEK) can't start cloud sessions either.
>
> If your organization has the [HIPAA configuration](/docs/en/hipaa-setup) applied, you can't use `/web-setup`. An Owner can turn on cloud sessions once the [unified HIPAA configuration](/docs/en/hipaa-setup#cloud-sessions-and-remote-control-under-the-hipaa-configuration) is applied, so ask an Owner whether that configuration is applied and whether cloud sessions are on.

If the GitHub CLI isn't installed or isn't authenticated, Claude Code opens the browser onboarding flow instead.
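
To see which flow to expect, you can check both conditions first. A minimal sketch, assuming you connect to github.com; `gh_ready` is a hypothetical helper and may not match the exact check Claude Code performs:

```bash
# Hypothetical helper: report whether gh is installed and signed in.
# Assumes github.com is the host you want to connect.
gh_ready() {
  if ! command -v gh >/dev/null 2>&1; then
    echo "gh is not installed"
    return 1
  fi
  # gh auth status exits non-zero when there is no working login for the host.
  if ! gh auth status --hostname github.com >/dev/null 2>&1; then
    echo "gh is not authenticated; run gh auth login"
    return 1
  fi
  echo "gh is ready"
}
```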

**1. Authenticate with the GitHub CLI**

In your shell, authenticate the GitHub CLI if you haven't already:

```bash
gh auth login
```

**2. Sign in to Claude**

In the Claude Code CLI, run `/login` to sign in with your claude.ai account. Skip this step if you're already signed in that way; authenticating with an API key doesn't meet this requirement. To check, run `/status` and confirm the **Login method** row shows a claude.ai account.

**3. Run /web-setup**

In the Claude Code CLI, run:

```text
/web-setup
```

Confirm the prompt to send your `gh` token to your Claude account. On success, Claude Code prints `Connected as <your-github-username>` and opens [claude.ai/code](https://claude.ai/code) in your browser. If your saved `gh` token renews every few hours, Claude Code v2.1.349 or later skips the prompt and opens a page where you connect GitHub instead.

If you don't have a cloud environment yet, `/web-setup` tries to create the [**Default** environment](/docs/en/cloud-environments#the-default-environment) after sending your token. The new environment has **Limited** network access and no setup script. Open the [environment selector](/docs/en/cloud-environments#configure-your-environment) to check for it, edit it, or add environment variables. Once `/web-setup` completes, you can start cloud sessions from your terminal with [`--cloud`](/docs/en/claude-code-on-the-web#from-terminal-to-cloud) or set up recurring tasks with [`/schedule`](/docs/en/routines).

#### Remove the `/web-setup` token

To remove the `/web-setup` GitHub token from your Claude account, disconnect GitHub at [claude.ai/customize/connectors](https://claude.ai/customize/connectors). Disconnecting deletes the GitHub credentials your cloud sessions use, whether they came from the browser or from `/web-setup`, so cloud sessions lose GitHub access until you connect again. Your local `gh` stays signed in, and the token remains valid on GitHub.

To invalidate the token itself, revoke it on GitHub. If you signed in to `gh` through the browser, the token belongs to the **GitHub CLI** entry under [**Settings > Applications > Authorized OAuth Apps**](https://github.com/settings/applications) on GitHub, and revoking that entry also signs the GitHub CLI out on your machines. Cloud sessions then lose GitHub access until you run `gh auth login` and `/web-setup` again.
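
To confirm that GitHub no longer accepts the token, you can make an authenticated request with it. A minimal sketch, assuming the token your local `gh` holds is the one `/web-setup` sent; `gh_token_valid` is a hypothetical helper:

```bash
# Hypothetical helper: test whether GitHub still accepts the local gh token.
# Assumes gh still holds the same token that /web-setup sent.
gh_token_valid() {
  local login
  # GET /user requires a valid token and returns the account's login name.
  if login="$(gh api user --jq .login 2>/dev/null)"; then
    echo "token is still valid for $login"
  else
    echo "request failed; token is revoked, expired, or GitHub is unreachable"
    return 1
  fi
}
```

After you only disconnect GitHub on claude.ai, the check should still succeed. After you revoke the token on GitHub, it should fail.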

## Start a task

With GitHub connected and an environment created, you're ready to submit tasks.

**1. Select a repository and branch**

From [claude.ai/code](https://claude.ai/code) or the Code tab in the Claude mobile app, click the repository selector below the input box and choose a repository for Claude to work in. If the input box at claude.ai/code is in the middle of the window, open the folder menu (the first control under the input box), then open the **Repositories** submenu. You can add multiple repositories to work across them in one session.

At claude.ai/code, to start Claude from a feature branch instead of the default branch, change the branch in the control that follows the repository selector. To start without a repository at claude.ai/code, select the **No repository** or **Start from scratch** option in the repository selector.

**2. Choose a permission mode**

The [permission mode control](/docs/en/permission-modes#switch-permission-modes) shows the permission mode the session will run in. At claude.ai/code, select the **Permission mode** option in the input box's **+** menu, then choose a permission mode:

* **Auto**: a classifier reviews Claude's actions instead of asking you. This mode appears unless your organization turns off [auto mode](/docs/en/permission-modes#eliminate-prompts-with-auto-mode). If it's grayed out on claude.ai/code, select a model that supports auto mode.
* **Accept edits**: Claude can run most shell commands and make most file edits without asking you.
* **Plan**: Claude proposes an approach and waits for you to approve it before editing files.

Cloud sessions don't offer Manual or Bypass permissions. See the [full list of permission modes](/docs/en/permission-modes#available-modes) for what each one allows.

**3. Describe the task and submit**

Type a description of what you want and press Enter. Be specific:

* Name the file or function: "Add a README with setup instructions" or "Fix the failing auth test in `tests/test_auth.py`" is better than "fix tests"
* Paste error output if you have it
* Describe the expected behavior, not just the symptom

Claude clones the repositories, runs your setup script if configured, and starts working. Each task gets its own session and its own branch, so you don't need to wait for one to finish before starting another.

## Prefill sessions

You can prefill the prompt, repositories, and environment for a new session by adding query parameters to the [claude.ai/code](https://claude.ai/code) URL. Use this to build integrations such as a button in your issue tracker that opens Claude Code with the issue description as the prompt.

| Parameter | Description |
| :- | :- |
| `prompt` | Prompt text to prefill in the input box. The alias `q` is also accepted. |
| `repositories` | Comma-separated list of `owner/repo` slugs to preselect. The alias `repo` is also accepted. |
| `environment` | Name or ID of the [environment](#connect-github) to preselect. |

URL-encode each value. The example below opens the form with a prompt and a repository already selected:

```text
https://claude.ai/code?prompt=Fix%20the%20login%20bug&repositories=acme/webapp
```
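
To generate these links from a script, percent-encode the free-text values. A minimal Bash sketch; `urlencode` and `prefill_url` are hypothetical helpers, and the sketch assumes `owner/repo` slugs can be passed unencoded, as in the example URL:

```bash
# Hypothetical helper: percent-encode every byte except unreserved characters.
urlencode() {
  local LC_ALL=C s="$1" out="" c byte i   # C locale: iterate byte by byte
  for ((i = 0; i < ${#s}; i++)); do
    c="${s:i:1}"
    case "$c" in
      [a-zA-Z0-9._~-]) out+="$c" ;;
      *)
        printf -v byte '%d' "'$c"              # numeric value of the byte
        printf -v c '%%%02X' $((byte & 255))
        out+="$c"
        ;;
    esac
  done
  printf '%s' "$out"
}

# Hypothetical helper: prefill_url PROMPT REPOS [ENVIRONMENT]
# Assumes REPOS (comma-separated owner/repo slugs) needs no encoding.
prefill_url() {
  local url
  url="https://claude.ai/code?prompt=$(urlencode "$1")&repositories=$2"
  if [ -n "${3:-}" ]; then
    url+="&environment=$(urlencode "$3")"
  fi
  printf '%s\n' "$url"
}

prefill_url "Fix the login bug" "acme/webapp"
# prints https://claude.ai/code?prompt=Fix%20the%20login%20bug&repositories=acme/webapp
```

Encoding matters most for issue text: an unencoded `&` or `#` in the prompt would end the `prompt` value early.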

## Review and iterate

When Claude finishes, review the changes, leave feedback on specific lines, and keep going until the diff looks right.

**1. Open the diff view**

After Claude pushes its changes to a branch, the **Changes** card in the panel beside the chat shows the lines added and removed across the session, for example `+42 -18`. Click those counts to open the diff view.

* To show the panel when it's hidden, click **Activity panel** or **Show session rail** in the session's title bar.
  * If you don't see either button, open the title bar's **⋯** menu. Select **View options** or **More > View options**, then select **Show session rail**.
* To compare against another branch or find a missing file, see [Review changes](/docs/en/claude-code-on-the-web#review-changes).

**2. Leave inline comments**

Hover over a line in the diff and click the **+** that appears beside its line number to open a comment box. Type your feedback and press Enter. Claude receives your comments when you send your next message, and it sees each comment with its location.

**3. Create a pull request**

If the **Changes** card is out of view, [show the panel again](/docs/en/claude-code-on-the-web#review-changes). Create a pull request or a draft from the card:

* Click **Create PR**. Claude Code creates the pull request with a generated title and description.
* To open a draft instead, right-click **Create PR**, select **Create draft PR** to change what the button does, then click the button.

**4. Keep iterating after the PR**

The session stays live after the PR is created. Paste CI failure output or reviewer comments into the chat and ask Claude to address them. To have Claude monitor the PR automatically, see [Auto-fix pull requests](/docs/en/claude-code-on-the-web#auto-fix-pull-requests).
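
If you use the GitHub CLI, you can pull the failing CI output to paste into the chat. A minimal sketch, assuming your CI runs on GitHub Actions and you run it inside a clone of the repository; `failed_ci_log` and the 100-line limit are illustrative:

```bash
# Hypothetical helper: print the end of the latest failed run's log for a branch.
# Assumes GitHub Actions CI and a working directory inside the repository.
failed_ci_log() {
  local branch="$1" run_id
  run_id="$(gh run list --branch "$branch" --status failure --limit 1 \
    --json databaseId --jq '.[0].databaseId // empty')" || return 1
  if [ -z "$run_id" ]; then
    echo "no failed runs found for $branch" >&2
    return 1
  fi
  # --log-failed limits output to failed steps; tail keeps the paste short.
  gh run view "$run_id" --log-failed | tail -n 100
}
```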

## Troubleshoot setup

### No repositories appear after connecting GitHub

If you connected GitHub in the browser, a private repository appears only when the Claude GitHub App has access to it. [Install the app](https://github.com/apps/claude/installations/new) on the account or organization that owns the repository and give the app access to that repository, or ask an organization owner to install or approve it.

If you connected with `/web-setup`, sessions reach every repository your `gh` token can access. Run `gh repo view OWNER/REPO` in your shell to check that your GitHub CLI login can see the repository, and run `/web-setup` again if you've switched `gh` accounts since connecting.
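
To run that check for several repositories at once, loop over them. A minimal sketch; `check_repos` is a hypothetical helper, and it assumes `gh` is still signed in to the account you used for `/web-setup`:

```bash
# Hypothetical helper: report which OWNER/REPO slugs the gh login can see.
# Assumes gh uses the same account that was connected with /web-setup.
check_repos() {
  local repo rc=0
  for repo in "$@"; do
    if gh repo view "$repo" >/dev/null 2>&1; then
      echo "visible: $repo"
    else
      echo "not visible: $repo"
      rc=1   # keep checking, but report failure at the end
    fi
  done
  return "$rc"
}
```

For example, `check_repos acme/webapp acme/api` prints one line per repository (both slugs are placeholders).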

### The page only shows a GitHub login button

To work in a GitHub repository in a cloud session, [connect your GitHub account](#connect-github), or run `/web-setup` from your terminal if you use the GitHub CLI. If you'd rather not connect GitHub at all, see [Remote Control](/docs/en/remote-control) to run Claude Code on your own machine and monitor it from your browser or phone.

### "Claude Code isn't available on your account"

Your seat in the selected organization doesn't include Claude Code. If you belong to another organization, click **Switch organization** on that page. Otherwise, ask an Owner of the organization to assign you a [seat that includes Claude Code](https://support.claude.com/en/articles/11845131-use-claude-code-with-your-team-or-enterprise-plan).

### `/web-setup` says "Not signed in to Claude"

If `/web-setup` responds with "Not signed in to Claude. Run /login first.", the CLI doesn't have a valid claude.ai sign-in. This can also happen when a previous sign-in has expired. Run `/login`, sign in with your claude.ai account, then run `/web-setup` again.

### `/web-setup` warns that your token doesn't have the `workflow` scope

If `/web-setup` says your GitHub CLI token doesn't have the `workflow` scope, you can continue, but GitHub can reject some pushes made with that token, such as pushes that change GitHub Actions workflow files. To add the scope, run `gh auth refresh -s workflow` in your shell, then run `/web-setup` again.
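
To refresh only when the scope is missing, check first. A minimal sketch, assuming `gh auth status` prints a "Token scopes" line and you have a single `gh` account; `ensure_workflow_scope` is a hypothetical helper:

```bash
# Hypothetical helper: add the workflow scope only if it's missing.
# Assumes gh auth status lists scopes on a "Token scopes" line for one account.
ensure_workflow_scope() {
  if gh auth status 2>&1 | grep -i 'token scopes' | grep -qw 'workflow'; then
    echo "workflow scope present"
  else
    gh auth refresh -s workflow && echo "scope added; run /web-setup again"
  fi
}
```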

### `/web-setup` shows "No commands match" or "Unknown command"

`/web-setup` runs inside the Claude Code CLI, not your shell. Launch `claude` first, then type `/web-setup` at the prompt.

If Claude Code's command menu shows `No commands match "/web-setup"`, or submitting `/web-setup` returns `Unknown command: /web-setup` or says it's unavailable, the command is hidden. The cause is usually that you're authenticated with an API key or third-party provider. Remove any [credential that takes priority over a `/login` sign-in](/docs/en/authentication#authentication-precedence), restart Claude Code, then run `/login` with your claude.ai account.
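
Such credentials often come from environment variables. The sketch below lists which of a few common ones are set. The variable names are an assumed, non-exhaustive set, so check the authentication precedence page for the full order; `list_credential_vars` is a hypothetical helper:

```bash
# Hypothetical helper: print which credential-related variables are exported.
# The list is an assumption and isn't exhaustive. Values are never printed.
list_credential_vars() {
  local name
  for name in ANTHROPIC_API_KEY ANTHROPIC_AUTH_TOKEN \
    CLAUDE_CODE_USE_BEDROCK CLAUDE_CODE_USE_VERTEX; do
    if [ -n "$(printenv "$name")" ]; then
      echo "$name is set"
    fi
  done
}
```

Running `unset` on a listed variable affects only the current shell, so also remove it from your shell profile if it's set there.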

On Team and Enterprise plans, the command is hidden by default: the [Quick setup toggle](/docs/en/claude-code-on-the-web#quick-setup-for-team-and-enterprise) is off until an Owner turns it on. While it's off, [connect GitHub from the browser](#connect-github) instead.

The command is also hidden in two other cases:

* Your organization's `allow_remote_sessions` policy is off. In this case, submitting `/web-setup` returns [`Cloud sessions are disabled by your organization's policy`](/docs/en/errors#cloud-sessions-are-disabled-by-your-organizations-policy). Before v2.1.268, this case also returned `Unknown command: /web-setup`.
* Your Enterprise organization has [Zero Data Retention](/docs/en/zero-data-retention) enabled, or has the [HIPAA configuration](/docs/en/hipaa-setup) applied.

### "Could not create a cloud environment" or "No cloud environment available" when using `--cloud`

If your organization has [turned off personal environments](/docs/en/cloud-environments#if-your-organization-turned-off-personal-environments), choose an [organization-shared](/docs/en/cloud-environments#organization-shared-environments) or [self-hosted](/docs/en/self-hosted-environments) environment.

Otherwise, cloud session features create a default cloud environment automatically if you don't have one. If you see "Could not create a cloud environment", automatic creation failed. If you see "No cloud environment available", your CLI predates automatic creation. In either case, add an environment from the [environment selector](/docs/en/cloud-environments#configure-your-environment) at [claude.ai/code](https://claude.ai/code).

### Setup script failed

The [setup script](/docs/en/cloud-environments#setup-scripts) exited with a non-zero status, so the session either failed to start or started without whatever the script didn't install. If the session started, you can keep working in it.

Common causes:

* A package install failed because your [network access level](/docs/en/cloud-environments#access-levels) doesn't allow the registry. **Limited** with **Allow package managers** checked covers most package managers; **None** blocks their public registries.
* The script references a file or path that doesn't exist in a fresh clone.
* A command that works locally needs a different invocation on Ubuntu.
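
You can catch missing files by running the script against a throwaway clone, which has none of your untracked or ignored files. A minimal sketch, assuming you saved a local copy of the script and that it expects to run from the repository root; `try_setup_in_fresh_clone` is a hypothetical helper:

```bash
# Hypothetical helper: try_setup_in_fresh_clone REPO_URL /absolute/path/to/script
# Assumes the script expects the repository root as its working directory.
try_setup_in_fresh_clone() {
  local repo_url="$1" script="$2" dir rc=0
  dir="$(mktemp -d)" || return 1
  # The subshell keeps the cd from changing your current directory.
  { git clone --quiet "$repo_url" "$dir/repo" &&
    (cd "$dir/repo" && bash "$script"); } || rc=$?
  rm -rf "$dir"
  return "$rc"
}
```

This runs the script on your own machine, including any installs. Running it inside a disposable Ubuntu container avoids that and can also expose commands that behave differently on Ubuntu.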

To debug, add `set -x` at the top of the script to see which command failed. For non-critical commands, append `|| true` so they don't fail the script. After you fix the cause, start a new session so the script runs again. If the failure came from a [cloud scheduled task](/docs/en/routines) run, click **Run now** on the task's detail page instead of starting a new session.
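
A minimal sketch of both techniques, assuming your script also uses `set -e` to stop at the first error; `install_required` and `install_optional` are hypothetical stand-ins for your real commands:

```bash
#!/bin/bash
set -e   # assumption: stop at the first failing command
set -x   # print each command before it runs

# Hypothetical stand-ins for real install commands.
install_required() { echo "required install done"; }
install_optional() { echo "optional install failed" >&2; return 1; }

install_required           # a failure here stops the script
install_optional || true   # a failure here is ignored
echo "setup finished"
```

With `set -e`, the last traced commands before the script exits point to the step that failed.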

### New sessions hang or time out during setup

If new sessions stall on the setup script step or fail with a generic container error before the script finishes, the script is likely exceeding the roughly five-minute time budget for building the [environment cache](/docs/en/cloud-environments#environment-caching). Heavy steps such as pulling large Docker images, syncing full dependency trees, or downloading model weights often push the total over the limit, especially when they run one after another.
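
To find the slow steps, you can time each one. A minimal sketch, assuming you can read the script's output, for example by running it locally; `timed` is a hypothetical helper and `sleep 1` stands in for a real install:

```bash
# Hypothetical helper: timed LABEL COMMAND [ARGS...]
# Runs the command, logs elapsed whole seconds to stderr, keeps its exit status.
timed() {
  local label="$1" start="$SECONDS" rc=0
  shift
  "$@" || rc=$?
  echo "[$label] $((SECONDS - start))s" >&2
  return "$rc"
}

timed "dependencies" sleep 1   # placeholder for a real install command
```

Steps that run one after another add up, so their total needs to stay under roughly 300 seconds.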

To fix the timeout, trim the script so it reliably finishes in under five minutes:

* Run independent installs in parallel with `&` and a final `wait` instead of running them serially.
* Move the largest downloads out of the setup script and into a [SessionStart hook](/docs/en/cloud-environments#setup-scripts-vs-sessionstart-hooks) that launches them in the background, so the session becomes usable while they finish.
* Remove long retry sleeps from the setup script, since a stalled retry loop counts against the budget.
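
A minimal sketch of parallel installs. A bare `wait` returns success even when a background job failed, so this version waits on each process ID instead. `run_parallel` and the two install functions are hypothetical, and the sketch assumes the steps don't depend on each other:

```bash
#!/bin/bash
# Hypothetical helper: run each named step in the background,
# wait for all of them, and fail if any step failed.
run_parallel() {
  local pids=() step pid rc=0
  for step in "$@"; do
    "$step" &
    pids+=("$!")
  done
  for pid in "${pids[@]}"; do
    wait "$pid" || rc=1
  done
  return "$rc"
}

# Hypothetical stand-ins for independent install commands.
install_node_deps() { sleep 1; echo "node deps done"; }
install_python_deps() { sleep 1; echo "python deps done"; }

run_parallel install_node_deps install_python_deps
```

The total time is close to the slowest step rather than the sum. Keep steps that share a lock, such as two `apt-get install` calls, in the same function.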

### Session keeps running after closing the tab

Closing the tab or navigating away doesn't stop the session. It continues running in the background until Claude finishes the current task, then idles. From the sidebar, you can [archive a session](/docs/en/claude-code-on-the-web#archive-sessions) to hide it from your list, or [delete it](/docs/en/claude-code-on-the-web#delete-sessions).

## Next steps

These pages cover what you can do after your first task:

* [Use Claude Code in the cloud](/docs/en/claude-code-on-the-web): teleport sessions to your terminal, share sessions, and auto-fix pull requests
* [Configure cloud environments](/docs/en/cloud-environments): network access levels, environment variables, and setup scripts for cloud sessions
* [Cloud scheduled tasks](/docs/en/routines): automate work on a schedule, via API call, or in response to GitHub events
* [CLAUDE.md](/docs/en/memory): give Claude persistent instructions and context that load at the start of every session
* Install the Claude mobile app for [iOS](https://apps.apple.com/us/app/claude-by-anthropic/id6473753684) or [Android](https://play.google.com/store/apps/details?id=com.anthropic.claude) to monitor sessions from your phone. From the Claude Code CLI, `/mobile` shows a QR code for [claude.ai/mobile](https://claude.ai/mobile) that opens the right app store for your phone.