# Orchestrate subagents at scale with dynamic workflows
Source: https://code.claude.com/docs/en/workflows

Dynamic workflows orchestrate many subagents from a script Claude writes and you can rerun. Use them for codebase audits, large migrations, and cross-checked research.

> [!NOTE]
>
> Dynamic workflows are available on all paid plans, with Anthropic API access, and on Amazon Bedrock, Google Cloud's Agent Platform, and Microsoft Foundry. On Pro, turn them on from the Dynamic workflows row in `/config`.

A dynamic workflow is a JavaScript script that orchestrates many [subagents](/docs/en/sub-agents) at once. Claude writes the script for the task you describe, and a runtime executes it in the background while your session stays responsive.

Reach for a workflow when a task needs more agents than one conversation can coordinate, or when you want the orchestration codified as a script you can read and rerun. Examples include a codebase-wide bug sweep, a 500-file migration, a research question that needs sources cross-checked against each other, and a hard plan worth drafting from several independent angles before you commit to one.

## When to use a workflow

[Subagents](/docs/en/sub-agents), [skills](/docs/en/skills), [agent teams](/docs/en/agent-teams), and workflows can all run a multi-step task. The difference is who holds the plan:

| | Subagents | Skills | Agent teams | Workflows |
| :- | :- | :- | :- | :- |
| What it is | A worker Claude spawns | Instructions Claude follows | A lead agent supervising peer sessions | A script the runtime executes |
| Who decides what runs next | Claude, turn by turn | Claude, following the prompt | The lead agent, turn by turn | The script |
| Where intermediate results live | Claude's context window | Claude's context window | A shared task list | Script variables |
| What's repeatable | The worker definition | The instructions | The team definition | The orchestration itself |
| Scale | A few delegated tasks per turn | Same as subagents | A handful of long-running peers | Dozens to hundreds of agents per run |
| Interruption | Restarts the turn | Restarts the turn | Teammates keep running | Resumable in the same session |

A workflow moves the plan into code. With subagents, skills, and agent teams, Claude is the orchestrator: it decides turn by turn what to spawn or assign next, and intermediate results pass through a context window or a shared task list. A workflow script holds the loop, the branching, and the intermediate results itself, so Claude's context holds only the final answer.

Moving the plan into code also lets a workflow apply a repeatable quality pattern, not just run more agents. It can have independent agents adversarially review each other's findings before they're reported, or draft a plan from several angles and weigh the drafts against each other. Either way, you get a more trustworthy result than a single pass produces.
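
Here is a minimal sketch of the adversarial review pattern, using the `agent()` and `pipeline()` calls described in [What the saved script looks like](#what-the-saved-script-looks-like). The two stubs, the prompts, the schemas, and the `reviewedFindings` wrapper are hypothetical, added so the sketch runs under Node.js. A script Claude writes may be organized differently.

```javascript
// Hypothetical stand-ins for the runtime's globals, with canned answers.
const pipeline = (items, fn) => Promise.all(items.map(item => fn(item)))
const agent = async prompt =>
  prompt.startsWith('Find')
    ? { findings: ['GET /users has no auth check', 'GET /health has no auth check'] }
    : { refuted: prompt.includes('/health') }

// Hypothetical output schemas, so each agent returns JSON instead of prose.
const findingsSchema = {
  type: 'object',
  required: ['findings'],
  properties: { findings: { type: 'array', items: { type: 'string' } } },
}
const verdictSchema = {
  type: 'object',
  required: ['refuted'],
  properties: { refuted: { type: 'boolean' } },
}

async function reviewedFindings() {
  // One agent proposes findings. They stay in a script variable.
  const found = await agent('Find route handlers with no auth check.', { schema: findingsSchema })

  // An independent reviewer tries to refute each finding.
  const reviewed = await pipeline(found?.findings ?? [], async finding => ({
    finding,
    verdict: await agent(`Try to refute this finding: ${finding}`, { schema: verdictSchema }),
  }))

  // Keep only findings that a reviewer checked and failed to refute.
  return reviewed.filter(r => r.verdict && !r.verdict.refuted).map(r => r.finding)
}

reviewedFindings().then(console.log) // [ 'GET /users has no auth check' ]
```

The raw findings and the verdicts never leave the script. Only the filtered list is returned.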

## Run a bundled workflow

The quickest way to see a workflow in action is to run `/deep-research`, the [built-in workflow](#bundled-workflows) Claude Code includes for investigating a question across many sources. Agents work through a set of phases in the background while your session stays free, and you get one report at the end instead of a turn-by-turn transcript.

**1. Run the workflow**

Run `/deep-research` with a question you want investigated. It fans out web searches across several angles, fetches and cross-checks the sources it finds, and synthesizes a cited report.

```text wrap theme={null}
/deep-research What changed in the Node.js permission model between v20 and v22?
```

**2. Allow workflows**

Claude Code asks whether to allow the workflow. Select **Yes** to continue. The exact prompt depends on your permission mode. See [Approve the plan before it runs](#approve-the-plan-before-it-runs) for the per-mode options.

**3. Watch progress**

The run starts in the background. Run `/workflows` to open its progress view:

```text wrap theme={null}
/workflows
```

If `/workflows` shows a list of runs instead, select the run you just started and press `Enter`. The view shows each phase with its agent count. Drill into any phase to see its agents and what each one found. See [Watch the run](#watch-the-run) for the full set of controls.

You can also watch from the task panel below the input box: a one-line progress summary appears there while the run is going. Press `↓` to focus it, then `Enter` to expand.

**4. Read the report**

When the run finishes, the report appears in your session. It cites the sources each claim came from and leaves out claims that didn't survive cross-checking.

When the verifier agents can't check a claim, such as after a rate limit or API error, the report lists that claim as unverified instead of counting it as refuted.
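
The distinction matters because a missing verdict is not a vote against the claim. This sketch shows one way to separate the three outcomes. The `classifyClaim` helper, the vote values, and the simple-majority rule are assumptions for illustration, not the logic `/deep-research` uses.

```javascript
// Hypothetical helper. A vote is 'supported', 'refuted', or null when the
// verifier couldn't check the claim (for example, after an API error).
function classifyClaim(votes) {
  const cast = votes.filter(vote => vote !== null)
  if (cast.length === 0) return 'unverified' // no verifier finished

  // Assumed rule: a strict majority of the votes actually cast must support it.
  const supporting = cast.filter(vote => vote === 'supported').length
  return supporting * 2 > cast.length ? 'confirmed' : 'refuted'
}

console.log(classifyClaim(['supported', 'supported', 'refuted'])) // confirmed
console.log(classifyClaim(['refuted', null, 'refuted'])) // refuted
console.log(classifyClaim([null, null, null])) // unverified
```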

To run a workflow for your own task, [have Claude write one](#have-claude-write-a-workflow), and once a run does what you wanted you can [save it](#save-the-workflow-for-reuse) as a command of your own.

### Bundled workflows

Claude Code includes `/deep-research` as a built-in workflow:

| Command | What it does |
| :- | :- |
| `/deep-research <question>` | Fans out web searches on a question across several angles, fetches and cross-checks the sources it finds, votes on each claim, and returns a cited report with claims that didn't survive cross-checking filtered out. Requires the [WebSearch tool](/docs/en/tools-reference#websearch-tool-behavior) to be available |

[Workflows you save](#save-the-workflow-for-reuse) become commands in the same way and appear in `/` autocomplete alongside `/deep-research`.

### Watch the run

Workflows run in the background, so the session stays responsive while agents work. Run `/workflows` at any time to list running and completed workflows, then select one to open its progress view. When the session has only one run, `/workflows` skips the list and opens that run. To stop a running workflow from the list without opening it, select it and press `x`.

The progress view shows each phase with its agent counts. The footer lists the key for each action:

| Key | Action |
| :- | :- |
| `↑` / `↓` | Select a phase or agent |
| `Enter` or `→` | Drill into the selected phase, then into an agent's detail. In the detail, `Enter` expands or collapses it |
| `Esc` or `←` | Back out one level |
| `j` / `k` | Scroll within the agent detail when it overflows |
| `f` | Filter the agent list in the selected phase by status. Press again to cycle |
| `p` | Pause or resume the run |
| `x` | Stop the selected agent, or stop the whole workflow when focus is on the run |
| `r` | Restart the selected running agent |
| `s` | [Save](#save-the-workflow-for-reuse) the run's script as a command |

The agent detail lists the agent's prompt, its recent tool calls, and its result. Each call shows its state, such as still running or failed. When the agent keeps a task list of its own, the detail shows it too, with each task's status.

Press `Enter` to expand the detail. The prompt and result then show in full, and each listed call shows its input and the start of its result.

## Have Claude write a workflow

You can have Claude write a workflow for your task in two ways:

* [Ask for a workflow](#ask-for-a-workflow-in-your-prompt) in your prompt, either in your own words or by including the keyword `ultracode`, and Claude writes one for the task.
* [Let Claude decide with ultracode](#let-claude-decide-with-ultracode): set `/effort ultracode` and Claude plans a workflow for every substantive task in the session.

You can also run a workflow command that already exists: a [bundled workflow](#bundled-workflows) like `/deep-research`, or one you've [saved](#save-the-workflow-for-reuse).

### Ask for a workflow in your prompt

To run a single task as a workflow without changing the session's effort level, include the keyword `ultracode` in your prompt. Asking in your own words, for example "use a workflow" or "run a workflow", also works: Claude treats a direct request as the same opt-in.

```text wrap theme={null}
ultracode: audit every API endpoint under src/routes/ for missing auth checks
```

Claude Code highlights the keyword in your input and Claude writes a workflow script for the task instead of working through it turn by turn. The keyword only chooses how Claude structures the work: the agents' tool calls receive the same permission checks and [sandboxing](/docs/en/sandboxing) as any other tool call in the session.

If the run does what you wanted, you can [save it as a command](#save-the-workflow-for-reuse) afterward. If you already have an orchestrator built another way, such as a folder of subagent prompts or a skill that fans work out, you can point Claude at it and ask for a workflow that does the same thing.

#### Dismiss or turn off the keyword

To use the word `ultracode` without asking for a workflow, skip the keyword for one prompt or turn the keyword off for every prompt:

* **One prompt, as you type**: put the word in backticks.

  For example, this prompt is a regular request to search your files:

  ```text wrap theme={null}
  find every file that mentions `ultracode`
  ```
* **One prompt, already highlighted in your terminal**: press `Backspace` right after the word, or press `Alt+W`. On macOS, that key is `Option+W` with [Option as Meta](/docs/en/terminal-config#enable-option-key-shortcuts-on-macos).
* **Every prompt**: turn off [**Ultracode keyword trigger**](/docs/en/settings-reference#workflowkeywordtriggerenabled) in `/config`.

#### Where the keyword works

The `ultracode` keyword starts a dynamic workflow only in a prompt you type yourself. You can type it at the interactive prompt, in an IDE extension panel, in a [Remote Control](/docs/en/remote-control) client, or in an Agent SDK application that stamps your keyboard input's [`origin`](/docs/en/agent-sdk/typescript#sdkmessageorigin) as `{ kind: "human" }`. It doesn't start a workflow when it reaches the session another way:

* a prompt passed with `-p`
* a prompt an Agent SDK application sends without stamping it as human input
* a scheduled task prompt
* a webhook payload or pull request comment relayed into the conversation

### Let Claude decide with ultracode

Ultracode is a Claude Code setting that turns on automatic workflow orchestration for the session, at whichever [effort level](/docs/en/model-config#adjust-effort-level) the session uses. With it on, Claude plans a workflow for each substantive task instead of waiting for you to ask. Turn it on at the Claude Code prompt:

```text wrap theme={null}
/effort ultracode
```

To start a session with ultracode already on, launch with `claude --effort ultracode`, which also sets the effort level to `xhigh`.

To turn it on from the `/effort` slider, press `Tab` to flip the **Ultracode** toggle, then `Enter` to apply it. [Adjust effort level](/docs/en/model-config#adjust-effort-level) lists the routes that turn ultracode on.

With ultracode on, Claude decides when a task warrants a workflow. A single request can turn into several workflows in a row: one to understand the code, one to make the change, and one to verify it. This applies to every task in the session, so each request uses more tokens and takes longer than the same request without a workflow. On a subscription plan those tokens draw on your usage limits, so a session with ultracode on reaches a session or weekly limit sooner than the same work with it off.

Turning ultracode on already opts you in to large runs, so these checks don't apply while it's on:

* The [`Large workflow` warning](#cost) doesn't appear on a workflow run
* The session's [concurrent subagent limit](/docs/en/sub-agents#concurrent-subagent-limit) isn't enforced for the subagents Claude spawns with the Agent tool
* In auto permission mode, you aren't asked to [approve the first workflow launch](#approve-the-plan-before-it-runs)

`/effort ultracode` lasts for the current session; to have every session start with it, set the [`ultracode`](/docs/en/settings-reference#ultracode) setting. Turn it off with `/effort ultracode off` when you return to routine work. The `/effort` slider offers the toggle only [when ultracode is available](/docs/en/model-config#when-ultracode-is-available). Before v2.1.284, `/effort ultracode` set the session to `xhigh`, and `/effort ultracode off` failed with `Invalid argument`.

### Approve the plan before it runs

In the CLI, the prompt to approve a workflow run shows its planned phases and these options:

* **Yes, run it**: start the run
* **Yes, and don't ask again for `<name>` in `<path>`**: start, and skip this prompt for this workflow in this project from now on. Claude Code offers this option when you run a bundled, saved, or plugin workflow by name, not for a script Claude wrote for the current task.
* **View raw script**: read the script before deciding
* **No**: cancel

`Ctrl+G` opens the script in your editor. With **Yes, run it** or **No** selected, press `Tab` to [add a comment](/docs/en/permissions#add-a-comment-when-you-answer-a-permission-prompt) to your answer.

Whether you see this prompt depends on your [permission mode](/docs/en/permission-modes):

| Permission mode | When you're prompted |
| :- | :- |
| Auto | First launch only. Any **Yes** records consent in your user settings, and later launches start without prompting. Skipped entirely when ultracode is on |
| Manual, accept edits | Every run, unless you've selected **Yes, and don't ask again** for that workflow in this project |
| Bypass permissions | Claude Code doesn't prompt you. The run starts immediately |
| `claude -p`, Agent SDK | Claude Code doesn't prompt you |
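
The table can be read as a small decision function. This is a sketch of that reading only: the function name and option names are hypothetical, not Claude Code settings.

```javascript
// Hypothetical model of the table: does launching a workflow show a prompt?
function promptsForLaunch({
  mode, // 'auto', 'default' (Manual), 'acceptEdits', 'bypassPermissions'
  headless = false, // claude -p or the Agent SDK
  ultracode = false,
  consented = false, // an earlier Yes in auto mode was recorded
  remembered = false, // "Yes, and don't ask again" for this workflow and project
}) {
  if (headless || mode === 'bypassPermissions') return false
  if (mode === 'auto') return !ultracode && !consented
  return !remembered // manual and accept edits
}

console.log(promptsForLaunch({ mode: 'auto' })) // true
console.log(promptsForLaunch({ mode: 'auto', ultracode: true })) // false
console.log(promptsForLaunch({ mode: 'default', consented: true })) // true
```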

In `claude -p` and the Agent SDK, the Workflow tool call goes through the same [permission evaluation](/docs/en/agent-sdk/permissions#how-permissions-are-evaluated) as the rest of the session. Deny rules, ask rules, and `dontAsk` mode apply to the call. To let the workflow start in these runs, use one of these:

* **Permission rule**: add `Workflow` to your allow rules to approve every workflow, or `Workflow(<name>)` to approve one saved workflow by name.
* **Auto permission mode**: run in [auto mode](/docs/en/permission-modes#eliminate-prompts-with-auto-mode), where the classifier reviews the call and can approve it.
* **Bypass permissions mode**: run in bypass permissions mode.
* **A hook**: return `"allow"` for the call from a [`PreToolUse`](/docs/en/hooks#pretooluse) hook. In [plan mode](/docs/en/permission-modes#analyze-before-you-edit-with-plan-mode), the workflow doesn't start on the hook's approval alone, so use a permission rule or your host's approval there instead.
* **Your host**: approve the call from the MCP tool you pass to the [`--permission-prompt-tool`](/docs/en/cli-reference#cli-flags) flag or from an Agent SDK [`canUseTool`](/docs/en/agent-sdk/user-input#handle-tool-approval-requests) callback.
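
For the permission rule option, this sketch adds a `Workflow` rule to a settings object and prints the resulting JSON. It assumes allow rules live in the `permissions.allow` array of your settings file. The `allowWorkflow` helper and the workflow name `audit-routes` are hypothetical.

```javascript
// Hypothetical helper: returns a copy of the settings with one more allow rule.
function allowWorkflow(settings, name) {
  // With a name, approve that saved workflow only. Without one, approve all.
  const rule = name ? `Workflow(${name})` : 'Workflow'
  const allow = new Set(settings.permissions?.allow ?? []) // a Set avoids duplicates
  allow.add(rule)
  return { ...settings, permissions: { ...settings.permissions, allow: [...allow] } }
}

const updated = allowWorkflow({ permissions: { allow: ['Read'] } }, 'audit-routes')
console.log(JSON.stringify(updated)) // {"permissions":{"allow":["Read","Workflow(audit-routes)"]}}
```

The named form is the narrower grant, so it suits an unattended run that needs only one saved workflow.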

In the Desktop app, you approve the run from a card that shows the workflow name. The progress view appears in the Background tasks side pane.

The subagents the workflow spawns use your [permission rules](/docs/en/settings-reference#permission-settings), and Claude Code picks their permission mode by the rules under [which permission mode a subagent runs in](/docs/en/sub-agents#permission-modes). To avoid prompts on a long run, add the tools the agents need to your allow rules before starting.

### Save the workflow for reuse

When Claude writes a workflow for a task you'll repeat, you can save that run's script as a command. A process like a review you run on every branch then runs the same orchestration each time.

Run `/workflows`, select the run you want to keep, and press `s`. In the save dialog, `Tab` toggles between the two save locations:

* `.claude/workflows/` in your project: shared with everyone who clones the repo
* `~/.claude/workflows/` in your home directory: available in every project, visible only to you. If you set [`CLAUDE_CONFIG_DIR`](/docs/en/env-vars), this location is the `workflows/` directory under that path.

The save dialog shows the resolved path for the personal location. Press `Enter` to save. The workflow runs as `/<name>` in future sessions from either location.

Claude Code checks the save location for symlinks before writing, and shows an error instead of writing through one:

* Project location: Claude Code refuses if `.claude`, `.claude/workflows`, or the target file is a symlink.
* Personal location: Claude Code refuses only if the target file itself is a symlink, so a `~/.claude` directory managed by a dotfiles tool still works.
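
The two rules differ only in how many paths are checked. This sketch models that difference. The `canSave` helper and the example paths are hypothetical, and an in-memory set stands in for real filesystem checks.

```javascript
// Hypothetical model of the symlink check. `configDir` is a .claude directory.
function canSave(location, configDir, file, isSymlink) {
  const target = `${configDir}/workflows/${file}`
  const checked =
    location === 'project' ? [configDir, `${configDir}/workflows`, target] : [target]
  return !checked.some(path => isSymlink(path))
}

// Hypothetical layout: both .claude directories are symlinks.
const links = new Set(['/repo/.claude', '/home/dev/.claude'])
const isSymlink = path => links.has(path)

console.log(canSave('project', '/repo/.claude', 'review.js', isSymlink)) // false
console.log(canSave('personal', '/home/dev/.claude', 'review.js', isSymlink)) // true
```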

In a monorepo with several `.claude/` directories, you can keep workflows alongside the package they apply to. Saving to the project location writes to the closest `.claude/workflows/` directory that already exists between your working directory and the repository root, or to the repository root if none exists yet. Project workflows also load from every `.claude/workflows/` along that path, and when more than one defines the same name Claude Code runs the one closest to the working directory.

If a project workflow and a personal workflow share a name, the project one runs.
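
These lookup rules amount to walking from the working directory up to the repository root and taking the first match. A minimal sketch, assuming POSIX paths and a working directory inside the repository. The helper names and the directory layout are hypothetical.

```javascript
// Hypothetical layout: existing workflow directories and the names they define.
const existing = {
  '/repo/.claude/workflows': ['review', 'release'],
  '/repo/packages/api/.claude/workflows': ['review'],
  '/home/dev/.claude/workflows': ['release', 'notes'],
}
const personal = '/home/dev/.claude/workflows'

// Candidate project directories, closest to the working directory first.
function projectDirs(cwd, root) {
  const parts = cwd.slice(root.length).split('/').filter(Boolean)
  return parts
    .map((_, i) => [root, ...parts.slice(0, parts.length - i)].join('/'))
    .concat(root)
    .map(dir => `${dir}/.claude/workflows`)
}

// Saving uses the closest existing directory, or the repository root.
const saveDir = (cwd, root) =>
  projectDirs(cwd, root).find(dir => dir in existing) ?? `${root}/.claude/workflows`

// Running checks project directories first, then the personal one.
const resolve = (name, cwd, root) =>
  [...projectDirs(cwd, root), personal].find(dir => existing[dir]?.includes(name))

console.log(saveDir('/repo/packages/web', '/repo')) // /repo/.claude/workflows
console.log(resolve('review', '/repo/packages/api', '/repo')) // /repo/packages/api/.claude/workflows
console.log(resolve('release', '/repo/packages/api', '/repo')) // /repo/.claude/workflows
```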

### Distribute a workflow in a plugin

To share a workflow across teams or repositories, include it in a [plugin](/docs/en/plugins/overview). Place the script in a `workflows/` directory at the plugin root, or point to a different location with the [`workflows` manifest field](/docs/en/plugins/manifest-reference#fields).

Plugin workflows are namespaced by the plugin name. A plugin called `acme-tools` containing a script whose `meta.name` is `release-audit` runs as `/acme-tools:release-audit`.

### Pass input to a saved workflow

A saved workflow can accept input through the `args` parameter. The script reads it as a global named `args`. Use this to supply a research question, a list of target paths, or a configuration object at invocation time instead of editing the script for each run.

The following command runs a saved workflow with a JSON array of issue numbers, so the script can call array methods on the `args` global:

```text wrap theme={null}
/triage-issues [1024, 1025, 1030]
```

If `args` is omitted, the global is `undefined` inside the script.
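
A script that reads `args` therefore needs to handle the missing case. This sketch shows what the body of a `triage-issues` script might look like. The stubs, the prompt, and the `triageIssues` wrapper are hypothetical. In a saved script, `args` is a global rather than a parameter.

```javascript
// Hypothetical stand-ins for the runtime's globals.
const pipeline = (items, fn) => Promise.all(items.map(item => fn(item)))
const agent = async prompt => `done: ${prompt}`

async function triageIssues(args) {
  // Fall back to an empty list when args is undefined or not an array.
  const issues = Array.isArray(args) ? args : []
  const results = await pipeline(issues, number =>
    agent(`Triage issue #${number}.`, { label: `issue-${number}` }),
  )
  return results.filter(Boolean)
}

Promise.all([triageIssues([1024, 1025, 1030]), triageIssues(undefined)]).then(runs =>
  console.log(runs.map(run => run.length)),
) // [ 3, 0 ]
```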

## Example workflow prompts

A workflow fits best when the task is larger than one agent can hold in context, or when the same step needs to run across many items. The prompts below show common shapes. Each one asks Claude to write and run a workflow for that task; you don't write the script yourself.

### Audit many files for the same issue

Fan out one agent per file, then collect and verify the findings.

```text wrap theme={null}
use a workflow to audit every route handler under src/routes/ for missing authentication checks, and adversarially verify each finding before reporting it
```

### Keep fixing until a check passes

Run a checker, fix what failed, and repeat until it passes or stops making progress.

```text wrap theme={null}
use a workflow to run tsc --noEmit and keep fixing the reported errors until the type check passes or two rounds in a row make no progress
```
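
The script Claude writes for this prompt may contain a loop like the following sketch. The prompts, the schema, and the `fakeAgent` stub are hypothetical, and "progress" is assumed to mean a new lowest error count.

```javascript
const schema = { type: 'object', required: ['errors'], properties: { errors: { type: 'number' } } }

async function fixUntilClean(agent) {
  // The script has no shell access, so an agent runs the checker.
  // A null result counts as no progress.
  const check = async () =>
    (await agent('Run tsc --noEmit and report the error count.', { schema }))?.errors ?? Infinity

  let errors = await check()
  let best = errors
  let stalled = 0
  while (errors > 0 && stalled < 2) {
    await agent('Fix the errors that tsc --noEmit reports.')
    errors = await check()
    stalled = errors < best ? 0 : stalled + 1 // consecutive rounds without a new low
    best = Math.min(best, errors)
  }
  return { passed: errors === 0, errors }
}

// Hypothetical stub that replays a fixed sequence of error counts.
const fakeAgent = counts => async prompt =>
  prompt.startsWith('Run') ? { errors: counts.shift() } : 'fixed'

fixUntilClean(fakeAgent([5, 2, 2, 2])).then(console.log) // { passed: false, errors: 2 }
```

Comparing against the lowest count so far, rather than the previous round, also ends the loop when the count bounces up and down without improving.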

### Migrate many files in parallel

Discover the files to migrate, transform each one in an isolated copy so edits don't conflict, and verify each result.

```text wrap theme={null}
use a workflow to migrate every component under src/components/ from JavaScript to TypeScript, working on each file in its own isolated copy
```

### Review every changed file and write one summary

Run a reviewer per file, then pass all the findings to one agent that ranks and deduplicates them.

```text wrap theme={null}
use a workflow to review every file changed in this PR for correctness issues, then merge the per-file findings into one ranked summary
```
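
This is a fan-out followed by a fan-in. A minimal sketch of that shape, where the stubs, prompts, file names, and the `reviewChanges` wrapper are all hypothetical:

```javascript
// Hypothetical stand-ins for the runtime's globals, with canned answers.
const pipeline = (items, fn) => Promise.all(items.map(item => fn(item)))
const agent = async prompt =>
  prompt.startsWith('Review')
    ? `${prompt.split(' ')[1]}: possible null dereference`
    : `${prompt.split('\n').length - 1} findings ranked`

async function reviewChanges(files) {
  // Fan out: one reviewer per changed file.
  const reviews = await pipeline(files, file =>
    agent(`Review ${file} for correctness issues.`, { label: file }),
  )

  // Fan in: one agent sees every finding, so it can rank and deduplicate them.
  const findings = reviews.filter(Boolean)
  return agent(`Rank and deduplicate these findings:\n${findings.join('\n')}`)
}

reviewChanges(['src/a.ts', 'src/b.ts']).then(console.log) // 2 findings ranked
```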

### Research a topic across many sources

Fan out readers across changelogs, issues, and docs, then synthesize. The bundled `/deep-research` workflow does this; you can also describe a narrower version.

```text wrap theme={null}
use a workflow to research how our three competitors handle rate limiting: read their public docs and recent changelog entries in parallel, then compare the approaches
```

### Find issues until the list stops growing

Keep searching in rounds and stop when new rounds turn up nothing new.

```text wrap theme={null}
use a workflow to find flaky tests in this repo: run the suite repeatedly, record which tests fail intermittently, and stop once two rounds in a row find nothing new
```
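
The stopping rule needs only a set of what has been seen and a counter of quiet rounds. This sketch shows one way to write it. The prompt, schema, test names, and `fakeAgent` stub are hypothetical.

```javascript
const schema = {
  type: 'object',
  required: ['tests'],
  properties: { tests: { type: 'array', items: { type: 'string' } } },
}

async function findFlaky(agent) {
  const seen = new Set()
  let quiet = 0 // consecutive rounds that found nothing new
  for (let round = 1; quiet < 2; round++) {
    const result = await agent(`Round ${round}: run the suite and list intermittent failures.`, { schema })
    // A null result is treated as an empty round.
    const fresh = (result?.tests ?? []).filter(test => !seen.has(test))
    fresh.forEach(test => seen.add(test))
    quiet = fresh.length === 0 ? quiet + 1 : 0
  }
  return [...seen]
}

// Hypothetical stub that replays one list of failures per round.
const fakeAgent = rounds => async () => ({ tests: rounds.shift() ?? [] })

findFlaky(fakeAgent([['login'], ['login', 'upload'], ['upload'], []])).then(console.log)
// [ 'login', 'upload' ]
```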

### What the saved script looks like

When you [save a workflow](#save-the-workflow-for-reuse), the file in `.claude/workflows/` holds a `meta` block followed by a script body that orchestrates subagents.

Here is the shape of a small one so you can recognize what Claude generated:

```javascript theme={null}
export const meta = {
  name: 'audit-routes',
  description: 'Audit every route handler for missing auth checks',
}

const found = await agent('List every .ts file under src/routes/.', {
  schema: { type: 'object', required: ['files'], properties: { files: { type: 'array', items: { type: 'string' } } } },
})

const audits = await pipeline(found.files, file =>
  agent(`Audit ${file} for missing authentication checks.`, { label: file }),
)

return audits.filter(Boolean)
```

The body is plain JavaScript with top-level `await`. `agent()` spawns one subagent, `pipeline()` runs one per item in a list, and `parallel()` runs a set of agent tasks at the same time and waits for all of them.

An `agent()` call resolves to `null` if you stop it mid-run or it hits an unrecoverable API error. `pipeline()` keeps each `null` in the results array, which is why the example ends with `.filter(Boolean)` to drop those entries, including the slot of [an agent that stalled on every attempt](#when-an-agent-stalls-and-restarts).
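
Dropping those entries hides which items went unchecked. If that matters, a script could pair each result with its input and report the gaps, as in this sketch. The stubs, file names, and the `auditWithGaps` wrapper are hypothetical.

```javascript
// Hypothetical stand-ins: the agent for orders.ts resolves to null.
const pipeline = (items, fn) => Promise.all(items.map(item => fn(item)))
const agent = async prompt => (prompt.includes('orders.ts') ? null : 'no issues found')

async function auditWithGaps(files) {
  // Wrap each result with its file so a null can be traced back to its input.
  const pairs = await pipeline(files, async file => ({
    file,
    audit: await agent(`Audit ${file} for missing authentication checks.`, { label: file }),
  }))
  // A slot can itself be null, such as for an agent that stalled on every attempt.
  const audited = pairs.filter(pair => pair && pair.audit !== null).map(pair => pair.file)
  return {
    audited,
    missing: files.filter(file => !audited.includes(file)),
  }
}

auditWithGaps(['users.ts', 'orders.ts']).then(console.log)
// { audited: [ 'users.ts' ], missing: [ 'orders.ts' ] }
```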

In [auto mode](/docs/en/permission-modes#eliminate-prompts-with-auto-mode), the prompt your script passes to `agent()` doesn't count as a request from you when the classifier reviews that subagent's actions, because Claude Code marks it as text the script computed.

If you pass a `schema` on an `agent()` call, that subagent returns JSON matching the shape instead of prose. Claude Code checks the schema before starting the subagent: when it can prove the schema contradicts itself, the call fails with an error naming the contradiction, and the subagent never starts. One contradiction it can prove is a `required` key that `additionalProperties: false` rules out.
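
No object can satisfy such a schema, because the key must be present and is also forbidden. This sketch detects that one case. The `impossibleKeys` helper is hypothetical, ignores `patternProperties` and nested schemas, and is not the check Claude Code runs.

```javascript
// Hypothetical helper: required keys that additionalProperties: false forbids.
function impossibleKeys(schema) {
  if (schema.additionalProperties !== false) return [] // undeclared keys are allowed
  const declared = Object.keys(schema.properties ?? {})
  return (schema.required ?? []).filter(key => !declared.includes(key))
}

// "count" is required but never declared, so no object can match.
const contradictory = {
  type: 'object',
  required: ['files', 'count'],
  properties: { files: { type: 'array', items: { type: 'string' } } },
  additionalProperties: false,
}

console.log(impossibleKeys(contradictory)) // [ 'count' ]
```

Declaring `count` under `properties`, or removing it from `required`, resolves the contradiction.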

> [!NOTE]
>
> Starting February 16, 2027, a subagent starts in auto mode only if its schema is at most 4,096 characters, excluding descriptions. With a longer schema, the call resolves to `null`.

If the subagent's output still fails validation after five attempts, the call fails with an error that includes the last validation failure. To change the attempt count, set [`MAX_STRUCTURED_OUTPUT_RETRIES`](/docs/en/env-vars).

### Edit a saved script

To change a [workflow you saved](#save-the-workflow-for-reuse), edit its `.js` file or ask Claude to make the change. Before you edit or ask, run the `/workflow-authoring` [bundled skill](/docs/en/skills#bundled-skills) to load the script-writing reference Claude works from. The skill requires Claude Code v2.1.248 or later.

To run the edited version in the current session, run [`/reload-skills`](/docs/en/commands#all-commands) to re-read the workflow directories, then run `/<name>` again.

Claude Code applies these rules to each part of the file when it loads and runs the script:

* **`meta` block**: keep `export const meta` as the first statement, and keep it a plain object literal with a `name` and a `description`. If it contains anything other than literal values, such as a variable, a function call, or a spread, Claude Code drops `/<name>` from `/` autocomplete.
* **Body**: besides `agent()`, `pipeline()`, and `parallel()`, you can call `phase()` to group the agents that follow under a title in the progress view, call `log()` to show a message above the phases, and read the [`args`](#pass-input-to-a-saved-workflow) global. If the body has a syntax error, Claude Code reports it when you run the workflow.
* **`phases`**: if you list them in `meta`, give each entry exactly the title you pass to `phase()`. A `phase()` title with no entry gets a progress group of its own.
* **Timestamps and randomness**: Claude Code makes `Date.now()`, `Math.random()`, and a no-argument `new Date()` throw inside the script, so that a [relaunched run](#resume-after-a-pause) repeats the same `agent()` calls. Pass a timestamp in through `args` instead.
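
This sketch follows those rules together: literal-only `meta`, `phase()` titles, and a timestamp taken from `args`. The `startedAt` field, the stubs, and the `body` wrapper are hypothetical.

```javascript
// In a saved script, this is `export const meta` and comes first in the file.
const meta = {
  name: 'nightly-report',
  description: 'Summarize changes merged before a given time',
}

// Hypothetical stand-ins for the runtime's globals.
const phasesSeen = []
const phase = title => phasesSeen.push(title)
const log = message => console.log(message)
const agent = async prompt => prompt

async function body(args) {
  // Date.now() would throw in a workflow, so the caller supplies the time.
  const startedAt = args?.startedAt ?? 'now'

  phase('Collect')
  log(`Collecting changes before ${startedAt}`)
  const changes = await agent(`List the changes merged before ${startedAt}.`)

  phase('Summarize')
  return agent(`Summarize: ${changes}`)
}

body({ startedAt: '2025-01-01T00:00:00Z' }).then(console.log)
```

Because the time arrives as input, relaunching with the same `args` builds the same first prompt.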

You can also edit [the script of a single run](#how-a-workflow-runs). [Resume a run](#resume-after-a-pause) covers which agents run again when you relaunch an edited script. For the Workflow tool's inputs, see its entry in the [Agent SDK reference](/docs/en/agent-sdk/typescript#workflow).

## How a workflow runs

The workflow runtime executes the script in an isolated environment, separate from your conversation. Intermediate results stay in script variables instead of landing in Claude's context.

Claude Code writes each run's script to a file under your session's directory in `~/.claude/projects/`, unless Claude started the run from the path of an existing script file. Claude receives the script's path when the run starts, so you can ask for it. Open that file to read the orchestration Claude wrote, diff it against a previous run's script, or edit it and ask Claude to relaunch from the edited version.

Claude can start a workflow only from a script file the session is already allowed to read. To run a script kept outside your working directory, add its directory with [`/add-dir`](/docs/en/permissions#working-directories) or a [Read allow rule](/docs/en/permissions#read-and-edit) first.

The runtime tracks each agent's result as the run progresses, which is what makes a run [resumable](#resume-after-a-pause) within the same session.

### Prompt caching in a fan-out

Agents in the same run can read each other's [prompt cache](/docs/en/prompt-caching#subagents-and-the-cache). Two agents that run with the same model, effort level, agent type, tools, output schema, and working directory build the same tools-and-system-prompt prefix, so an agent that starts after a matching sibling's response has begun reads that sibling's cache on its first request.

A workflow agent's requests fall outside the main conversation's [cache TTL bucket](/docs/en/prompt-caching#which-ttl-each-request-gets), so its cache holds for five minutes by default, including on a Claude subscription. To keep it for an hour, set [`subagentPromptCacheTtl`](/docs/en/settings-reference#subagentpromptcachettl) to `1h`. The API bills 1-hour cache writes at a higher rate.

When a fan-out starts several matching agents at once, Claude Code holds all but the first until the first agent's response begins, then releases the held agents together so their first requests read the shared prefix instead of each processing it uncached. Claude Code caps the hold at [`CLAUDE_CODE_WORKFLOW_PREFIX_STAGGER_MS`](/docs/en/env-vars) milliseconds, `5000` by default. Set it to `0` to disable the hold.
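
This sketch models when each agent in a fan-out starts. It assumes one leading agent per matching prefix and the same response latency for every leader. The field names, values, and helpers are hypothetical.

```javascript
// Hypothetical key: agents match when all six properties are equal.
const prefixKey = a => JSON.stringify([a.model, a.effort, a.type, a.tools, a.schema, a.cwd])

// Start time in milliseconds for each agent launched at the same moment.
function startTimes(agents, firstResponseMs, capMs = 5000) {
  const leaders = new Set()
  return agents.map(a => {
    const key = prefixKey(a)
    if (!leaders.has(key)) {
      leaders.add(key)
      return 0 // the first agent with this prefix starts immediately
    }
    return Math.min(firstResponseMs, capMs) // held until the response begins or the cap
  })
}

const base = { model: 'm', effort: 'high', type: 'general', tools: ['Read'], schema: null, cwd: '/repo' }
const fanOut = [base, base, { ...base, cwd: '/repo/copy' }]

console.log(startTimes(fanOut, 1200)) // [ 0, 1200, 0 ]
console.log(startTimes(fanOut, 8000)) // [ 0, 5000, 0 ]
console.log(startTimes(fanOut, 1200, 0)) // [ 0, 0, 0 ]
```

The third agent has a different working directory, so it builds a different prefix and has no sibling cache to wait for.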

### Behavior and limits

The workflow runtime applies the following constraints:

| Constraint | Why |
| :- | :- |
| No mid-run user input | A run pauses on its own only for agent permission prompts and a [usage-limit wait](#when-a-run-hits-your-usage-limit). For sign-off between stages, run each stage as its own workflow |
| No direct filesystem or shell access from the workflow itself | Agents read, write, and run commands. The script coordinates the agents |
| No module loading: a script that contains `import()` fails before the run starts | The script body is plain JavaScript. Put work that needs a library in an agent's task |
| Up to 16 concurrent agents by default, fewer when Claude Code has fewer CPUs available, including inside a CPU-limited container. To change the limit, set [`CLAUDE_CODE_WORKFLOW_MAX_CONCURRENT_AGENTS`](/docs/en/env-vars#variables) to a value from 1 to 256, which requires Claude Code v2.1.269 or later | Bounds local resource use |
| In a fan-out, agents that share the first agent's prompt-cache prefix start up to 5 seconds after it by default | All but the first read the [prefix the first agent cached](#prompt-caching-in-a-fan-out) instead of each processing it uncached |
| Up to 4,096 items in a single `parallel()` or `pipeline()` call: the runtime rejects a longer list with an error | A silent cap would drop part of the workload without telling the script |
| 1,000 `agent()` calls per run | Prevents runaway loops |
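
When every item spawns its own agent, the 1,000-call limit applies before the 4,096-item limit does. One way to fit a larger list is to give each agent a batch of items, as in this sketch. The `batchForBudget` helper, the file names, and the budget of 900 calls are hypothetical.

```javascript
// Hypothetical helper: split items into at most `agentBudget` batches.
function batchForBudget(items, agentBudget) {
  const size = Math.ceil(items.length / agentBudget)
  const batches = []
  for (let i = 0; i < items.length; i += size) batches.push(items.slice(i, i + size))
  return batches
}

// 5,000 files exceed both limits if each one gets its own agent.
const files = Array.from({ length: 5000 }, (_, i) => `src/file-${i}.ts`)

// A budget of 900 leaves calls for discovery and summary agents.
const batches = batchForBudget(files, 900)
console.log(batches.length, batches[0].length) // 834 6
```

Passing `batches` to `pipeline()` with one `agent()` call per batch then stays under both limits.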

## Manage runs

Once a run starts, you manage it from the `/workflows` view, or by expanding its progress line in the task panel below the input box.

When you stop a run, it stays in the task panel while any of its agents' processes are still running. If you stop it again, Claude Code re-signals those processes.

### Resume a run

To resume a paused, stopped, or failed run, open it in [`/workflows`](#watch-the-run) and press `p`. If the progress view's footer doesn't list `p`, ask Claude to relaunch the workflow with the same script. Claude Code refuses to resume a run until its agents have exited. Agents that finished usually [return their saved results](#which-agents-run-again).

#### Which agents run again

Claude Code replays the run in the order agents start, and each agent either returns its saved result or runs again:

* **Completed**: returns its saved result. The first agent whose prompt differs from the previous run, because you edited the script or an earlier agent returned something different, runs again, and so does every agent after it, even ones that completed.

  Before v2.1.305, completed agents could also run again when you relaunched an unedited script whose `pipeline()` items or `parallel()` tasks ran more than one agent each. To stop those reruns for new runs, update Claude Code.
* **Still running when you stopped**: starts over. Stopping the whole run doesn't count any agent as failed.
* **Failed**, including [at a usage limit](#when-a-run-hits-your-usage-limit): runs again, and completed agents that started after it failed can run again too. Stopping one agent alone, by selecting it in [`/workflows`](#watch-the-run) and pressing `x`, counts as failing.

If you edit a script that started A, B, C, and D so that it starts A, C, B, and D, the second agent to start is now C, where the previous run started B. Relaunching returns A from cache and runs C, B, and D again.
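
The rule for completed agents is a prefix comparison on start order. A minimal sketch, assuming every agent in the previous run completed. The `replay` helper is hypothetical, and single letters stand in for prompts.

```javascript
// Hypothetical model: both arguments list prompts in the order agents start.
function replay(previous, current) {
  const firstDiff = current.findIndex((prompt, i) => prompt !== previous[i])
  const cut = firstDiff === -1 ? current.length : firstDiff
  // Agents before the first difference return saved results. The rest run again.
  return { cached: current.slice(0, cut), rerun: current.slice(cut) }
}

console.log(replay(['A', 'B', 'C', 'D'], ['A', 'C', 'B', 'D']))
// { cached: [ 'A' ], rerun: [ 'C', 'B', 'D' ] }
```

Under this model, an edit near the end of a script reruns fewer agents than an edit near the start.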

#### Resume after you leave the session

If you background your session or exit Claude Code while a workflow run is in progress, the run doesn't continue on its own. The run continues only when Claude relaunches it with a `Workflow` call, which [replays the run from its saved results](#which-agents-run-again).

* **You backgrounded the session or chose [`Move to background and exit`](/docs/en/agent-view#from-inside-a-session)**: if the run hasn't continued when you check the [background session](/docs/en/agent-view#what-carries-over-when-you-background), ask Claude there to relaunch the workflow. Depending on your [permission mode](#approve-the-plan-before-it-runs), Claude Code asks you to approve the relaunch first. If the session shows under `Needs input` in agent view, [attach to it](/docs/en/agent-view#attach-to-a-session) to answer the approval prompt.
* **The relaunch in the background session failed with `nothing to resume`**: ask Claude to start the workflow over as a new run. If Claude started the run from the path of a script file outside `~/.claude/projects/`, such as one in your working directory, Claude can't relaunch it in the background session.
* **You chose `Exit and stop tasks`, or weren't offered `Move to background and exit`**: the run stopped with the session, and Claude Code keeps the run's saved results under that session's directory in `~/.claude/projects/`. Resume the session with `claude --resume` in your shell, then ask Claude to relaunch the workflow. In a fresh session, Claude has no earlier run to relaunch and starts the workflow over.

In a [cloud session](/docs/en/claude-code-on-the-web), Claude Code also saves the run's results with the session's conversation history, which survives when the session's VM is reclaimed. When you [reopen such a session](/docs/en/claude-code-on-the-web#environment-expired) and ask Claude to relaunch the workflow, completed agents still return their saved results.

In local and cloud sessions alike, when Claude relaunches an earlier run and Claude Code can't find that run's saved results at all, the relaunch fails with a `nothing to resume` error instead of starting the run over on its own. Ask Claude to start the workflow over as a new run.
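
The relaunch outcomes in this section can be summarized as a small decision function. This is a rough sketch rather than Claude Code's logic: `relaunchOutcome`, its fields, and the session labels are hypothetical.

```javascript
// Hypothetical summary of what happens when you ask Claude to relaunch.
// session is one of the illustrative labels 'background', 'resumed', 'cloud', or 'fresh'.
function relaunchOutcome({ session, savedResultsFound, scriptOutsideProjectsDir = false }) {
  // A fresh session has no earlier run, so the workflow starts over.
  if (session === 'fresh') return 'start over';

  // A script path outside ~/.claude/projects/ can't be relaunched
  // in a background session.
  if (session === 'background' && scriptOutsideProjectsDir) return "can't relaunch";

  // Missing saved results fail the relaunch instead of restarting the run.
  if (!savedResultsFound) return 'nothing to resume';

  return 'replay from saved results';
}

console.log(relaunchOutcome({ session: 'resumed', savedResultsFound: true }));
// replay from saved results
```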

### When a run hits your usage limit

When an agent hits your claude.ai [usage limit](/docs/en/interactive-mode#wait-for-a-usage-limit-to-reset), the run pauses rather than failing that agent. The agents that hit the limit wait for the reset, and no new agents start. Shortly after the limit resets, the waiting agents run again and the run continues on its own. Pausing requires Claude Code v2.1.271 or later, or [v2.1.319 or later](/docs/en/desktop#claude-code-version-in-the-code-tab) in the Desktop [Code tab](/docs/en/desktop). On earlier versions, the affected agents fail.

While the run waits, its progress line in the task panel and the [`/workflows`](#watch-the-run) header show when the limit resets. In the Code tab, you see `Paused at usage limit`. Keep the app open so the run can continue.

The run pauses only when all of the following conditions hold. If any one doesn't, the affected agent fails instead:

* The session is signed in with a claude.ai subscription without [usage-based billing](/docs/en/interactive-mode#start-a-wait-yourself), and is one of these session types:
  * An interactive terminal session. A run doesn't pause in [non-interactive mode](/docs/en/headless) with `claude -p` or the [Agent SDK](/docs/en/agent-sdk/overview), in a [background session](/docs/en/agent-view), or in a [Remote Control](/docs/en/remote-control) or [agent team](/docs/en/agent-teams) teammate session.
  * A local session you started in the Code tab. A run doesn't pause in an SSH, WSL, or [scheduled task](/docs/en/desktop-scheduled-tasks) session, in one started from Remote Control or through a [corporate launcher](/docs/en/corporate-launcher), or while [`CLAUDE_CODE_DISABLE_NONESSENTIAL_TRAFFIC`](/docs/en/env-vars#variables) is set.
* [`autoContinueAtUsageLimit`](/docs/en/settings-reference#autocontinueatusagelimit) is on. This is the same setting that lets the session itself [wait for a usage limit to reset](/docs/en/interactive-mode#wait-for-a-usage-limit-to-reset). If you turn it off during a wait, the wait ends and the waiting agents fail.
* In the Code tab, the **Auto-continue when limits reset** checkbox on a [session-limit card](/docs/en/errors#youve-hit-your-session-limit) is checked, as it is by default. If you uncheck it, runs in your Code tab sessions stop pausing, unless managed settings set `autoContinueAtUsageLimit` to `true`.
* The limit resets within 24 hours. A weekly limit can reset further out.
* The run hasn't already waited twice. When it hits the limit a third time, the agent fails.
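
These conditions combine as a single AND. The sketch below is a simplified model under stated assumptions: `pausesAtUsageLimit` and every field except `autoContinueAtUsageLimit` are hypothetical names, and all ineligible session types (headless, background, SSH, and so on) collapse into any `sessionType` other than the two eligible labels.

```javascript
const DAY_MS = 24 * 60 * 60 * 1000;

// Hypothetical predicate: true means the run pauses, false means the agent fails.
function pausesAtUsageLimit(run) {
  const inTerminal = run.sessionType === 'interactive-terminal';
  const inCodeTab = run.sessionType === 'code-tab-local' && !run.nonessentialTrafficDisabled;

  // In the Code tab, the checkbox must be checked unless managed settings force the behavior on.
  const codeTabAllows = run.autoContinueChecked || run.managedAutoContinue;

  return (
    run.claudeAiSubscription &&
    !run.usageBasedBilling &&
    (inTerminal || (inCodeTab && codeTabAllows)) &&
    run.autoContinueAtUsageLimit &&
    run.msUntilReset <= DAY_MS && // resets within 24 hours
    run.waitsSoFar < 2 // a third hit fails the agent
  );
}

// Illustrative values for an interactive terminal session.
const terminalRun = {
  sessionType: 'interactive-terminal',
  claudeAiSubscription: true,
  usageBasedBilling: false,
  autoContinueAtUsageLimit: true,
  autoContinueChecked: true,
  managedAutoContinue: false,
  nonessentialTrafficDisabled: false,
  msUntilReset: 3 * 60 * 60 * 1000,
  waitsSoFar: 0,
};

console.log(pausesAtUsageLimit(terminalRun)); // true
console.log(pausesAtUsageLimit({ ...terminalRun, waitsSoFar: 2 })); // false
```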

To finish a run whose agents failed at the limit, ask Claude to [relaunch the workflow](#which-agents-run-again) after the limit resets.

### When an agent stalls and restarts

The stall window is how long Claude Code waits for output from an agent before it ends the attempt. An agent that produces no output for the whole window starts over from the same prompt. In [`/workflows`](#watch-the-run), its name gains a `(retry 1)` suffix and its detail shows `attempt 2 (stalled)`. The restart is automatic, so you don't need to do anything.

Time the agent spends waiting on its own tool calls or on a [usage-limit reset](#when-a-run-hits-your-usage-limit) doesn't count toward the stall window. Any files the stalled attempt already changed stay changed.
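
To see which time counts, here is a minimal sketch that splits the silence since an agent's last output into labeled segments. `hasStalled` and the segment labels are the sketch's own names, not Claude Code's internals. The 10-minute window matches the default for `CLAUDE_ASYNC_AGENT_STALL_TIMEOUT_MS`, which is `600000` unless you raise `CLAUDE_STREAM_IDLE_TIMEOUT_MS`.

```javascript
const MINUTE_MS = 60 * 1000;

// Hypothetical check. Each segment is time elapsed since the agent's last output,
// labeled 'model', 'tool-call', or 'usage-limit' by what the agent was waiting on.
function hasStalled(segments, stallMs) {
  const countedMs = segments
    .filter((segment) => segment.waitingOn === 'model') // skip tool calls and limit waits
    .reduce((total, segment) => total + segment.ms, 0);
  return countedMs >= stallMs;
}

// 27 minutes of silence, but only the 7 spent waiting on the model count.
const silence = [
  { waitingOn: 'tool-call', ms: 20 * MINUTE_MS },
  { waitingOn: 'model', ms: 7 * MINUTE_MS },
];

// A 10-minute window (600000 ms).
console.log(hasStalled(silence, 10 * MINUTE_MS)); // false
```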

An agent restarts at most five times, counting any restart you ask for with `r`. If the sixth attempt stalls as well, the `agent()` call fails, and the start of the error says why:

* `agent stalled on all 6 attempts`: every attempt went the whole window without output. If the agent's work keeps it silent that long, lengthen the window.
* `agent lost its reply on all 6 attempts`: every attempt's response stream went silent and Claude Code gave up waiting on it. Lengthening the stall window doesn't help, because a [streaming idle watchdog](/docs/en/network-config#streaming-idle-watchdogs) ended the response first. `CLAUDE_STREAM_IDLE_TIMEOUT_MS` sets that watchdog's timeout.
* `agent abandoned after 6 attempts`: the attempts ended in different ways, which the error lists in order.
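
The restart limit and the three error prefixes fit together roughly like the loop below. It's a synchronous sketch, not the runtime's code: `runWithRestarts`, the outcome shape, and the reason labels are all hypothetical.

```javascript
const MAX_ATTEMPTS = 6; // the first attempt plus five restarts

// Hypothetical retry loop. attempt(n) returns { ok: true, value } or { ok: false, reason }.
function runWithRestarts(attempt) {
  const endings = [];
  for (let n = 1; n <= MAX_ATTEMPTS; n++) {
    const outcome = attempt(n);
    if (outcome.ok) return outcome.value;
    endings.push(outcome.reason); // record how each attempt ended, in order
  }

  if (endings.every((reason) => reason === 'stalled')) {
    throw new Error('agent stalled on all 6 attempts');
  }
  if (endings.every((reason) => reason === 'lost-reply')) {
    throw new Error('agent lost its reply on all 6 attempts');
  }
  // Only the prefix is shown here. The real error also lists the endings in order.
  throw new Error('agent abandoned after 6 attempts');
}

// Stalls twice, then succeeds on the third attempt.
const recovered = runWithRestarts((n) =>
  n < 3 ? { ok: false, reason: 'stalled' } : { ok: true, value: `done on attempt ${n}` }
);
console.log(recovered); // done on attempt 3
```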

You can give one agent or every agent more time to produce output before the window ends:

* **One agent**: pass `stallMs` in milliseconds on its `agent()` call, such as `agent(prompt, { stallMs: 1800000 })` for 30 minutes
* **Every agent**: set [`CLAUDE_ASYNC_AGENT_STALL_TIMEOUT_MS`](/docs/en/env-vars#variables), which also applies to subagents outside workflows
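
As a small sketch of the per-agent option, the snippet below lengthens the window for one slow stage. The `agent` function here is a stub so the example runs on its own, and `minutes` and the prompt text are hypothetical.

```javascript
// Stub standing in for the runtime's agent(); it only echoes what it received.
const agent = async (prompt, options = {}) => ({ prompt, options });

// Hypothetical helper that keeps millisecond values readable.
const minutes = (n) => n * 60 * 1000;

// Only this call gets the longer window; other agent() calls are unaffected.
const slowStage = agent('Draft a migration plan for the whole repository', {
  stallMs: minutes(30),
});

slowStage.then(({ options }) => console.log(options.stallMs)); // 1800000
```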

Whether the run continues after the failure depends on how your script called the agent:

* **Inside [`parallel()` or `pipeline()`](#what-the-saved-script-looks-like)**: the run carries on with `null` in place of the agent's result
* **Awaited directly**: the run ends with the error
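
Because a failed agent inside `pipeline()` yields `null`, a script can record which inputs failed instead of passing `null` downstream. The sketch below uses stubs for `agent` and `pipeline` so it runs standalone. The directory names and `auditAll` are hypothetical.

```javascript
// Stub for agent(): fails for one prompt to simulate an agent that ran out of attempts.
const agent = async (prompt) => {
  if (prompt.includes('billing')) throw new Error('agent stalled on all 6 attempts');
  return `done: ${prompt}`;
};

// Stub for pipeline(): runs one agent per item and keeps null in a failed agent's slot.
const pipeline = (items, fn) => Promise.all(items.map((item) => fn(item).catch(() => null)));

// Hypothetical stage that separates completed results from failed inputs.
async function auditAll(dirs) {
  const results = await pipeline(dirs, (dir) => agent(`audit ${dir}`));
  return {
    completed: results.filter((result) => result !== null),
    failed: dirs.filter((_, i) => results[i] === null),
  };
}

// Inside pipeline(): the other audits still finish.
auditAll(['src/auth', 'src/billing', 'src/api']).then((report) => console.log(report));

// Called directly: the rejection propagates, which would end the run if left uncaught.
agent('audit src/billing').catch((error) => console.log(error.message));
```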

To try again, ask Claude to relaunch the workflow. [Resume a run](#resume-after-a-pause) covers what runs again.

### Cost

A workflow spawns many agents, so a single run can use meaningfully more tokens than working through the same task in conversation. Runs count toward your plan's usage and rate limits.

To gauge the spend before committing to a large task, run the workflow on a small slice first, such as one directory or a narrow question. You can stop the run in the `/workflows` view at any time and usually [keep completed work](#resume-after-a-pause). To keep runs to fewer agents, choose the `small` [size guideline](#set-a-size-guideline).
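
A trial on a small slice gives you a number to scale up. This back-of-the-envelope sketch assumes token use grows linearly with the number of files, which real runs may not follow. `projectTokens` is a hypothetical helper and the inputs are placeholder values, not measurements.

```javascript
// Hypothetical estimate. Assumption: token use scales linearly with file count.
function projectTokens(sliceTokens, sliceFiles, totalFiles) {
  const tokensPerFile = sliceTokens / sliceFiles;
  return Math.round(tokensPerFile * totalFiles);
}

// Placeholder inputs: a 20-file trial that used 80,000 tokens, scaled to 500 files.
console.log(projectTokens(80000, 20, 500)); // 2000000
```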

Claude Code also flags a run that grows unusually large. When a workflow schedules more than 25 agents, or its projected token total passes 1.5 million, its progress line in the task panel below the input box shows a `Large workflow` warning. The warning points you to [`/workflows`](#watch-the-run), where you can stop the run.

The warning is advisory: it doesn't pause or limit the run. Two settings affect whether it appears:

* If you choose a [size guideline](#set-a-size-guideline) yourself, its agent count replaces the 25-agent threshold. The built-in default guideline leaves the threshold at 25.
* Sessions with [ultracode](#let-claude-decide-with-ultracode) on don't show the warning, because turning ultracode on already opts you in to large runs.
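
Put together, the warning behaves roughly like the predicate below. `showsLargeWorkflowWarning` and its fields are hypothetical, and the per-guideline counts come from the size guideline table.

```javascript
const DEFAULT_AGENT_THRESHOLD = 25;
const TOKEN_THRESHOLD = 1500000;
const GUIDELINE_COUNTS = { small: 5, medium: 10, large: 50 };

// Hypothetical model of when the Large workflow warning appears.
// chosenGuideline is 'small', 'medium', or 'large', or undefined when you haven't picked a value yourself.
function showsLargeWorkflowWarning({ agents, projectedTokens, chosenGuideline, ultracode = false }) {
  if (ultracode) return false; // ultracode opts in to large runs

  // The built-in default guideline leaves the threshold at 25.
  const agentThreshold = GUIDELINE_COUNTS[chosenGuideline] ?? DEFAULT_AGENT_THRESHOLD;
  return agents > agentThreshold || projectedTokens > TOKEN_THRESHOLD;
}

console.log(showsLargeWorkflowWarning({ agents: 12, projectedTokens: 400000 })); // false
console.log(
  showsLargeWorkflowWarning({ agents: 12, projectedTokens: 400000, chosenGuideline: 'medium' })
); // true
```

The same 12-agent run is flagged when you pick `medium` yourself, but not when `medium` is only the built-in default.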

Claude Code picks each workflow agent's model in the same [order it uses for subagents](/docs/en/sub-agents#choose-a-model). A model the script names for a stage counts as the per-invocation model in that order. When nothing else assigns one, the agent runs on your session's model.

You can control the model cost in the following ways:

* Check `/model` before a large run if you usually switch to a smaller model for routine work
* When you describe the task, ask Claude to use a smaller model for stages that don't need the strongest one

When an [`availableModels` allowlist](/docs/en/model-config#restrict-model-selection) blocks a model the script requests for an agent, that agent runs on a substituted model instead, following the same [substitution rules as subagents](/docs/en/sub-agents#when-an-allowlist-blocks-a-subagent-model).

### Set a size guideline

A size guideline tells Claude how many agents to aim for when it writes a dynamic workflow. Claude Code sends the guideline to Claude as advice, not a cap, so a prompt that calls for a different scale still overrides it.

Each value maps to an agent count:

| Value | Agent count Claude aims for |
| :- | :- |
| `unrestricted` | No guideline: Claude sizes the workflow to the task |
| `small` | Fewer than 5 agents |
| `medium` | Fewer than 10 agents |
| `large` | Fewer than 50 agents |

The default is `medium`, or `small` when you're signed in on a Pro plan with Claude Code v2.1.271 or later. Until you choose a value, the `/config` row marks the value as the default, and the workflow's `Running in background` line names the size in force.

To change the guideline, pick a value for the Dynamic workflow size setting in `/config`, or run `/config workflowSizeGuideline=small`. You can also set the [`workflowSizeGuideline` key](/docs/en/settings-reference#workflowsizeguideline) in any settings file; that value takes precedence over `/config`, and Claude Code hides the `/config` row while a settings file provides one.

Changes take effect on the next prompt. The [runtime agent caps](#behavior-and-limits) still apply regardless of the setting.
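
The precedence described in this section can be sketched as a fallback chain. This is an illustrative model, and `resolveSizeGuideline`, `versionAtLeast`, and the field names are hypothetical.

```javascript
// Compares three-part numeric version strings such as '2.1.271'.
function versionAtLeast(version, minimum) {
  const [a, b] = [version, minimum].map((v) => v.split('.').map(Number));
  for (let i = 0; i < 3; i++) {
    if (a[i] !== b[i]) return a[i] > b[i];
  }
  return true;
}

// Hypothetical resolver: a settings file wins over /config, which wins over the default.
function resolveSizeGuideline({ settingsValue, configValue, plan, version }) {
  const builtInDefault = plan === 'pro' && versionAtLeast(version, '2.1.271') ? 'small' : 'medium';
  return settingsValue ?? configValue ?? builtInDefault;
}

console.log(resolveSizeGuideline({ plan: 'pro', version: '2.1.300' })); // small
console.log(
  resolveSizeGuideline({ settingsValue: 'large', configValue: 'small', plan: 'pro', version: '2.1.300' })
); // large
```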

### Turn workflows off

Workflows are available in the CLI, the Desktop app, the IDE extensions, [non-interactive mode](/docs/en/headless) with `claude -p`, and the [Agent SDK](/docs/en/agent-sdk/overview). The same disable settings apply on every surface.

You can turn workflows off for yourself in `/config`, in your settings, or with an environment variable:

* Toggle Dynamic workflows off in `/config`. This persists across sessions.
* Set `"disableWorkflows": true` in `~/.claude/settings.json`. This persists across sessions.
* Set `CLAUDE_CODE_DISABLE_WORKFLOWS=1`. Claude Code reads it at startup, so it applies to any session launched with the variable set.

To turn workflows off for your whole organization, set `"disableWorkflows": true` in [managed settings](/docs/en/managed-settings), or use the toggle on the [Claude Code admin settings](https://claude.ai/admin-settings/claude-code) page.

If you use only the admin settings toggle or [server-managed settings](/docs/en/server-managed-settings), workflows can still run when `ANTHROPIC_BASE_URL` points at an LLM gateway. For the settings to deploy, see [Keep dynamic workflows off in gateway sessions](/docs/en/llm-gateway#keep-dynamic-workflows-off-in-gateway-sessions).
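
The ways to turn workflows off, and the gateway gap, can be sketched as one check. `disableWorkflows` and `CLAUDE_CODE_DISABLE_WORKFLOWS` are the real names; `workflowsOff` and the other fields are hypothetical, and the sketch assumes the worst case, in which server-side settings don't apply in a gateway session.

```javascript
// Hypothetical model of whether workflows end up disabled for a session.
function workflowsOff({
  configToggleOff = false, // Dynamic workflows row in /config
  userSettings = {}, // ~/.claude/settings.json
  env = {},
  managedSettings = {}, // managed settings deployed for the organization
  serverSideOff = false, // admin toggle or server-managed settings
  viaGateway = false, // ANTHROPIC_BASE_URL points at an LLM gateway
}) {
  return (
    configToggleOff ||
    userSettings.disableWorkflows === true ||
    env.CLAUDE_CODE_DISABLE_WORKFLOWS === '1' ||
    managedSettings.disableWorkflows === true ||
    // Assumption: server-side settings alone don't cover gateway sessions.
    (serverSideOff && !viaGateway)
  );
}

console.log(workflowsOff({ serverSideOff: true })); // true
console.log(workflowsOff({ serverSideOff: true, viaGateway: true })); // false
```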

When workflows are disabled:

* The `/workflows` progress view, the workflow commands, and the `/workflow-authoring` skill are unavailable
* The `ultracode` keyword no longer triggers a run, and the **Ultracode** toggle is removed from `/effort`

A run that was already in progress keeps going.

Turning workflows off also makes [ultracode](#let-claude-decide-with-ultracode) unavailable. No managed setting disables ultracode alone: wherever it's [available](/docs/en/model-config#when-ultracode-is-available), users can turn it on with `/effort ultracode`. An [effort cap](/docs/en/model-config#organization-effort-limits) lowers the effort level of a session that has ultracode on, but doesn't turn ultracode off.

## Related resources

* [Run agents in parallel](/docs/en/agents): compare subagents, agent view, agent teams, and workflows
* [Create custom subagents](/docs/en/sub-agents): the worker primitive workflows orchestrate
* [Manage costs](/docs/en/costs): how multi-agent runs count toward usage limits