# Run parallel sessions with worktrees
Source: https://code.claude.com/docs/en/worktrees

Isolate parallel Claude Code sessions in separate git worktrees so changes don't collide. Covers the `--worktree` flag, subagent isolation, `.worktreeinclude`, cleanup, and non-git VCS hooks.

A [git worktree](https://git-scm.com/docs/git-worktree) is a separate working directory with its own files and branch, sharing the same repository history and remote as your main checkout. Running each Claude Code session in its own worktree gives it a separate copy of the files to edit, so one session can build a feature while a second fixes a bug.

> [!NOTE]
>
> If you use another version control system or the desktop app, follow the instructions for your setup:
>
> * **Other version control systems**: [configure hooks to replace the git logic](#non-git-version-control)
> * **Desktop app**: see [Run a session in its own worktree](/docs/en/desktop#run-a-session-in-its-own-worktree)

Worktrees are one of several ways to run Claude in parallel. They isolate file edits. [Subagents](/docs/en/sub-agents) split work up inside one session, and [cross-session messaging](/docs/en/cross-session-messaging) lets Claude pass findings between the sessions in your worktrees. See [Run agents in parallel](/docs/en/agents) to compare the approaches, or skip ahead to [Isolate subagents with worktrees](#isolate-subagents-with-worktrees) to use worktrees and subagents together.

Most sessions need only the first two sections: [start Claude in a worktree](#start-claude-in-a-worktree), then [clean up when you exit](#clean-up-worktrees). Return to the rest of the page when you need to [resume a session](#resume-a-worktree-session), [change how worktrees are created](#customize-worktree-creation), or [debug a failure](#troubleshooting).

## Start Claude in a worktree

Pass `--worktree` or `-w` with a name to create a worktree and start Claude in it. By default, the worktree is created under `.claude/worktrees/<name>/` at your repository root, on a new branch named `worktree-<name>`:

```bash
claude --worktree feature-auth
```

Run the command again with a different name in another terminal to start a second isolated session. If you omit the name, Claude generates one such as `bright-running-fox`.
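
To see what that default layout looks like in plain git terms, here is a rough sketch. `add_named_worktree` is a hypothetical helper, not part of Claude Code, and it defaults to `HEAD` as the base for simplicity rather than applying Claude Code's [base branch](#choose-the-base-branch) rules:

```bash
# Hypothetical helper: approximates the default path and branch naming only.
# Usage: add_named_worktree <name> [base]
add_named_worktree() {
  local name="$1" base="${2:-HEAD}" root
  root=$(git rev-parse --show-toplevel) || return 1
  # New branch worktree-<name>, checked out under .claude/worktrees/<name>
  git worktree add -b "worktree-$name" "$root/.claude/worktrees/$name" "$base"
}
```

Each name gets its own directory and branch, which is why two sessions with different names don't overwrite each other's edits.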

Before you start an interactive session with `--worktree` in a directory you haven't trusted, run `claude` there once and accept the [trust dialog](/docs/en/permissions#project-allow-rules-and-workspace-trust). Without that trust, Claude Code exits with an error. You can skip this step for `claude -p --worktree`, unless you also pass `--restricted`.

> [!TIP]
>
> Add `.claude/worktrees/` to your `.gitignore` so worktree contents don't appear as untracked files in your main checkout.

### Set up the worktree environment

A worktree is a fresh checkout, so initialize your development environment there: ask Claude to install dependencies, or run your project's setup yourself in the worktree directory under `.claude/worktrees/`. To carry gitignored files such as `.env` into every new worktree automatically, add a [`.worktreeinclude` file](#copy-gitignored-files-into-worktrees).

### Ask Claude to create a worktree

You can also ask Claude to "work in a worktree" during a session, and it creates one with the [`EnterWorktree`](/docs/en/tools-reference#enterworktree-tool-behavior) tool. Once in a worktree, Claude can switch directly to another one under `.claude/worktrees/` by calling `EnterWorktree` with the target path; the previous worktree stays on disk untouched.

When Claude enters a path outside the repository's `.claude/worktrees/` directory, Claude Code asks for your approval first. The move takes the session's working directory, write access, and project configuration such as `CLAUDE.md` and settings to that location. An `EnterWorktree` [permission rule](/docs/en/permissions) or choosing "don't ask again" doesn't suppress this prompt; only `bypassPermissions` mode skips it.

> [!NOTE]
>
> **Hook paths don't follow the worktree.** After Claude enters a worktree, Claude Code keeps `${CLAUDE_PROJECT_DIR}` in your [hooks](/docs/en/hooks#reference-scripts-by-path) where it was and passes the worktree path to them a different way:
>
> * **`${CLAUDE_PROJECT_DIR}` remains the same**: it still points at the directory the session started in, so a hook command such as `${CLAUDE_PROJECT_DIR}/.claude/hooks/check-style.sh` still runs the script there.
> * **`cwd` follows Claude**: the `cwd` field in the hook's [input JSON](/docs/en/hooks#common-input-fields) is the worktree root, and it moves again when Claude runs `cd`. Read it when a hook needs the worktree path.

#### Claude has no `EnterWorktree` tool

If you ask Claude to work in a worktree and it has no `EnterWorktree` or `ExitWorktree` tool, check whether [`permissions.blockWritesOutsideWorkingDirectories`](/docs/en/settings-reference#permissions-blockwritesoutsideworkingdirectories) is on. While the key is on, Claude Code removes both worktree tools or refuses calls to them.

You can keep working in worktrees while the key is on:

* **Interactive sessions**: start the session in a worktree with `claude --worktree`.
* **[Background sessions](/docs/en/agent-view#how-file-edits-are-isolated)**: Claude Code refuses a background session's edits in your main checkout until the session calls `EnterWorktree`, which it doesn't have. Any of these lets the session edit:
  * Start it with `claude --bg --worktree`
  * Set [`worktree.bgIsolation`](/docs/en/settings-reference#worktree-bgisolation) to `"none"`
  * Have Claude edit in a worktree made with `git worktree add` under the directory the session started in

To get the tools back, run `/status` in the session to list the [setting sources it loaded](/docs/en/settings#check-what-loaded), and remove the key from every file that sets it. Then restart Claude Code. If managed settings set the key, ask your administrator whether the policy should change.
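
A small sketch for finding which of those files mention the key. `find_block_writes_key` is a hypothetical helper, and it searches for the key as it appears in the JSON, under the literal name `"blockWritesOutsideWorkingDirectories"`:

```bash
# Hypothetical helper: print each existing file that mentions the key.
# The key is matched literally in the JSON; the value is not checked.
find_block_writes_key() {
  local file
  for file in "$@"; do
    if [ -f "$file" ] && grep -q '"blockWritesOutsideWorkingDirectories"' "$file"; then
      echo "$file"
    fi
  done
}
```

Pass it the settings files for the sources that `/status` lists, for example `find_block_writes_key .claude/settings.json .claude/settings.local.json`.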

## Clean up worktrees

When you exit an interactive session in a worktree Claude created with git, Claude checks for work: changed or untracked files, uncommitted work inside checked-out submodules, and new commits. Gitignored files, such as `.env`, don't count as work, so you can lose them at exit. Copy out any you need before exiting. For a worktree your [WorktreeCreate hook](/docs/en/hooks#worktreecreate) created, see [WorktreeRemove](/docs/en/hooks#worktreeremove).

What happens at exit depends on the worktree's state:

* **Claude Code finds another session in the worktree**: the worktree and branch stay even if you choose removal. Follow the `Worktree kept at` message.
* **The worktree is clean**:
  * If you [named](/docs/en/sessions#name-your-sessions) the session, or [resumed it](#resume-a-worktree-session) in an existing worktree on v2.1.359 or later, Claude asks before removing the worktree.
  * Otherwise, Claude removes the worktree and its branch automatically.
* **The worktree has work in it**: Claude prompts you to keep or remove the worktree. Keeping preserves the directory and branch so you can [return later](#resume-a-worktree-session). Removing deletes the worktree directory and its branch, along with all the work in them.
* **Another branch is checked out**: if the worktree is on a branch other than its own, and that branch has commits past the worktree's starting commit, Claude prompts you to keep or remove the worktree. Either answer keeps that other branch and its commits. Removing deletes the worktree directory and the worktree's own branch, the one Claude created with it.
* **The worktree's state can't be verified**: when Claude Code can't count the worktree's changes or can't inspect its submodule checkouts, it prompts you rather than removing the worktree automatically. The prompt names what it couldn't check.
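
Before exiting, you can run a rough version of this check yourself and list the gitignored files that don't count as work. This is a sketch with a hypothetical helper, `inspect_worktree`, not Claude Code's own check; you supply the commit the worktree started from, and it does no separate submodule inspection:

```bash
# Hypothetical helper. Usage: inspect_worktree <worktree-path> <starting-commit>
inspect_worktree() {
  local wt="$1" base="$2" changes commits
  # One line per changed path or untracked entry
  changes=$(git -C "$wt" status --porcelain | wc -l)
  # Commits on HEAD that the starting commit does not contain
  commits=$(git -C "$wt" rev-list --count "$base..HEAD") || return 1
  echo "changed or untracked entries: $((changes))"
  echo "new commits: $commits"
  echo "gitignored files:"
  git -C "$wt" ls-files --others --ignored --exclude-standard
}
```

If both counts are zero but the last list is not empty, those files can be lost when the worktree is removed.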

The worktree stays on disk after you exit these sessions:

* A session you start with `--worktree --tmux`
* A non-interactive run with `-p`

To remove the worktree, run `git worktree remove <path>`. If git refuses because the worktree is locked, run `git worktree unlock <path>` first.
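
Those two steps can be combined, as in this sketch. `remove_worktree` is a hypothetical helper, and it assumes no session or agent is still using the worktree, since it releases any lock it finds:

```bash
# Hypothetical helper. Assumption: nothing is still running in the worktree.
remove_worktree() {
  local wt="$1"
  git worktree remove "$wt" && return 0
  # unlock fails when the worktree isn't locked, so other failures stop here
  git worktree unlock "$wt" 2>/dev/null || return 1
  git worktree remove "$wt"
}
```

The helper never passes `--force`, so git still refuses to delete a worktree that has uncommitted changes or untracked files.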

On Windows, update to Git for Windows 2.54 or later before you run `git worktree remove` on a worktree that contains an NTFS junction. Older versions can also delete the files in the folder that the junction points to.

## Resume a worktree session

To return to a worktree you kept, run `claude --worktree <name> --resume <session-id>` from the main checkout, using the session ID printed on exit. For `<name>`, type the folder name under `.claude/worktrees/` with `/` in place of any `+`.
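
This sketch shows the conversion from folder name to `<name>`. `resume_command`, the folder `fix+login`, and `SESSION_ID` are hypothetical placeholders:

```bash
# Hypothetical helper: print the resume command for a worktree folder name.
resume_command() {
  local name
  name=$(printf '%s' "$1" | tr '+' '/')  # each + in the folder name becomes /
  printf 'claude --worktree %s --resume %s\n' "$name" "$2"
}

resume_command 'fix+login' 'SESSION_ID'
# prints: claude --worktree fix/login --resume SESSION_ID
```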

### Resume without `--worktree`

If a session ended while [isolated](#how-claude-code-enforces-isolation) in its worktree and you didn't [exit](#clean-up-worktrees) it, Claude Code returns the session to that worktree when you resume and keeps it isolated. This holds for interactive resumes, for `--continue` and `--resume` in [non-interactive mode](/docs/en/headless) with `-p`, and for the Agent SDK. Back inside the worktree, Claude can leave with the [`ExitWorktree`](/docs/en/tools-reference) tool [when the session has that tool](#claude-has-no-enterworktree-tool).

Before returning the session to its worktree, Claude Code verifies that the worktree is still a checkout separate from the main one, and declines to re-enter a worktree that fails the check. For a git worktree, the check reads the worktree's git metadata. A worktree without git metadata, such as one a [`WorktreeCreate` hook](#non-git-version-control) created, can also pass the check. The cases Claude Code still refuses, and how to recover from them, are listed under [Claude Code refuses to use a worktree](#claude-code-refuses-to-use-a-worktree). For the messages you see on resume and how to recover from each, see [The session resumes outside its worktree](#the-session-resumes-outside-its-worktree).

#### Which worktree Claude Code re-enters when you resume

Where you launch from, and how you resume, change what Claude Code re-enters:

* **Launch directory**: resume with `--resume` from the main checkout or another directory of the repository. Claude Code re-enters a worktree it created with git under `.claude/worktrees/` even when you launch from inside it. When you launch from inside any other worktree, Claude Code re-enters it only if it can verify the worktree from there. It declines when the worktree is its own repository, when the worktree has no git metadata, or when you launch from a subdirectory of a worktree you created with `git worktree add`. In those cases, launch from the main checkout.
* **`--continue`**: Claude Code picks the most recent session recorded under the directory you start from. On v2.1.359 or later, in interactive mode it can also pick a more recent session that started in that directory and crashed in a worktree under `.claude/worktrees/`.
* **`--fork-session`**: the forked session starts in the directory you launched Claude from, and Claude Code leaves the original session's worktree untouched.
* **Deleted worktree**: if the worktree directory no longer exists, Claude Code resumes the session in the directory you launched Claude from. It tells you the worktree is gone and clears the session's worktree binding.

> [!NOTE]
>
> Before v2.1.212, a non-interactive resume stayed in the starting directory and `ExitWorktree` reported that there was no active worktree session to exit.

### Resume a worktree session in VS Code

To resume a worktree session in the VS Code extension, [reopen the conversation](/docs/en/vs-code-guide#resume-past-conversations). When you reopen it, or the extension [reopens it after a window reload](/docs/en/vs-code-guide#continue-conversations-after-a-reload), it resumes in the worktree if Claude Code created the worktree under `.claude/worktrees/` and it still exists. To open the worktree in a new VS Code window, click the **Open** or **Open worktree** button on the worktree banner in the chat panel.

### Transcript location

When Claude enters or exits a worktree that Claude Code created with git, the transcript follows. Claude Code records the session under the session's new working directory, the same way [`/cd`](/docs/en/permissions#move-the-session-to-another-directory) does, so `/desktop` and `--resume` find it there. Exiting moves it back the same way.

## How Claude Code enforces isolation

While a session is isolated in a worktree, Claude Code blocks any tool call that fails the checks below. A session becomes isolated when you start it with `--worktree` and without `--tmux`, or when Claude moves it with `EnterWorktree`.

The same enforcement covers every subagent Claude spawns from the isolated session. It applies whether the session is interactive or started in the [background](/docs/en/agent-view#how-file-edits-are-isolated). [Subagents that run in their own worktree](#isolate-subagents-with-worktrees) carry the same checks.

Claude Code applies these checks:

* **File edits**: Claude Code blocks an `Edit`, `Write`, or `NotebookEdit` that targets a path in the main checkout. To change a file in the main checkout, edit it yourself or start an interactive session there.
* **Command working directory**: Claude Code blocks a Bash, PowerShell, or Monitor command whose working directory resolves to the main checkout, or whose working directory it can't verify stays outside it.
* **Git redirects**: Claude Code blocks a Bash or Monitor command when it can tell from the command's text that the command redirects git into the main checkout. The redirect can come through `git -C`, `--git-dir`, a `GIT_DIR` or `GIT_WORK_TREE` variable, or a `cd` into the main checkout before running git.

A command can still reach the main checkout in ways such as these:

* **Without git**: the command writes files there, such as with `cp` or a shell redirect
* **With git, when Claude Code can't tell from the text where git runs**: for example, inside a script, or when the command works out the path as it runs

Your [permissions](/docs/en/permissions) and [sandboxing](/docs/en/sandboxing) settings still apply to those commands.
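
Because git calls inside a script aren't visible in the command's text, a script you own could guard itself. This sketch relies on git's layout, where a linked worktree's git directory differs from the shared one. `require_linked_worktree` is a hypothetical helper, not one of Claude Code's checks, and it looks only at the current directory:

```bash
# Hypothetical guard: fail unless the current directory is in a linked worktree.
require_linked_worktree() {
  local git_dir common_dir
  git_dir=$(git rev-parse --absolute-git-dir) || return 1
  # Resolve symlinks so the two paths compare reliably
  git_dir=$(cd "$git_dir" && pwd -P) || return 1
  common_dir=$(cd "$(git rev-parse --git-common-dir)" && pwd -P) || return 1
  if [ "$git_dir" = "$common_dir" ]; then
    echo "refusing to run in the main checkout" >&2
    return 1
  fi
}
```

Call it as `require_linked_worktree || exit 1` near the top of the script. A path-prefix test wouldn't work here, because default worktrees live inside the main checkout's directory.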

The checks apply to the repository you launched Claude Code from. For a linked worktree, they also cover the main checkout it is linked from. For PowerShell commands, Claude Code applies only the working-directory check.

Claude sees each refusal as a tool error that names the worktree and says how to proceed. For a refused command, see [what the refusal message means and how to clear it](/docs/en/errors#command-blocked-by-the-worktree-isolation-checks).

## Isolate subagents with worktrees

Subagents can run in their own worktrees so parallel edits don't conflict. Ask Claude to "use worktrees for your agents", or add `isolation: worktree` to the frontmatter of a [custom subagent](/docs/en/sub-agents#supported-frontmatter-fields).

This subagent in `.claude/agents/` sets the field:

```markdown
---
name: refactorer
description: Applies mechanical refactors across many files
isolation: worktree
---

Apply the requested refactor across every affected file, then run the tests
and report the results.
```

If your [WorktreeCreate hook](/docs/en/hooks#worktreecreate) created the subagent's worktree, see [WorktreeRemove](/docs/en/hooks#worktreeremove). Otherwise, Claude Code checks the worktree with git when the subagent finishes:

* **Changed files, untracked files, or new commits**: the worktree stays until it qualifies for the [periodic sweep](#clean-up-subagent-and-background-session-worktrees).
* **A clean `git status` and no new commits**: Claude Code can remove the worktree right away.

Subagent worktrees use the same [base branch](#choose-the-base-branch) as `--worktree`, so they branch from your repository's default branch unless `worktree.baseRef` is set to `"head"`.

A subagent in its own worktree takes the instruction files it [starts with](/docs/en/sub-agents#what-loads-at-startup) from your main conversation, not from its worktree. When that worktree is in the default location under `.claude/worktrees/`, the subagent also doesn't load the `CLAUDE.md` file or `.claude/rules/` directory at the worktree's root as it reads files there, even if those differ on the worktree's branch.

### Clean up subagent and background-session worktrees

Claude Code runs a periodic sweep that removes worktrees that Claude created for subagents and [background sessions](/docs/en/agent-view#how-file-edits-are-isolated) once they are older than your [`cleanupPeriodDays`](/docs/en/settings-reference#cleanupperioddays) setting, following the [retention sweep rules](/docs/en/claude-directory#cleaned-up-automatically).

When you [background](/docs/en/agent-view#send-the-session-to-the-background) a `--worktree` session, its worktree becomes a background-session worktree that the sweep can remove. The sweep leaves a worktree in place in cases such as these:

* The worktree still holds work: changed or untracked files, or unpushed commits. Your gitignored files don't count, so copy out any you need.
* A checked-out submodule in the worktree holds changed or untracked files, or Claude Code can't inspect the worktree's submodules. This check requires Claude Code v2.1.274 or later.
* One of the [git config errors that block worktree creation](#git-lfs-content-is-missing-from-a-worktree-claude-code-created) applies.
* You created the worktree with `git worktree add` outside `.claude/worktrees/`.

#### Worktree locks and manual removal

Claude Code takes a `git worktree lock` on the worktree it creates for an agent, so concurrent cleanup can't remove it during the agent's first run, before any [resume](/docs/en/sub-agents#resume-subagents). A worktree Claude Code created for a backgrounded session holds the same lock while the session runs, so the sweep keeps the worktree and `git worktree remove` refuses to delete it.

The sweep also releases a lock Claude Code set for a session whose process has exited, so a killed background session doesn't leave its worktree permanently locked. The sweep never releases a lock you set yourself with `git worktree lock`.

To clean up a worktree that the sweep keeps, run `git worktree remove`, adding `--force` if the worktree has uncommitted changes or untracked files. If git refuses because the worktree is locked, run `git worktree unlock` on it first.
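
To see which worktrees are locked before you unlock anything, you can parse git's porcelain listing. This sketch uses a hypothetical helper, `list_locked_worktrees`, and assumes a git version whose `git worktree list --porcelain` output includes `locked` lines:

```bash
# Hypothetical helper: print the path of every locked worktree.
# Assumption: porcelain output marks locked entries with a "locked" line.
list_locked_worktrees() {
  git worktree list --porcelain | awk '
    /^worktree / { wt = substr($0, 10) }  # text after "worktree "
    /^locked/    { print wt }
  '
}
```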

## Customize worktree creation

Claude Code's defaults for creating worktrees cover most sessions: it creates them under `.claude/worktrees/`, branches them from your repository's default branch, and checks out only tracked files. The options in this section change those defaults.

### Choose the base branch

New worktrees branch from the repository's default branch. Set `worktree.baseRef` in [settings](/docs/en/settings-reference#worktree-baseref) to branch from your local `HEAD` instead. The setting accepts two values:

* `"fresh"` (default): branch from the repository's default branch on the remote, usually `main`, so the worktree starts from a clean tree matching the remote.
* `"head"`: branch from your current local `HEAD`, so the worktree carries your unpushed commits. Inside a worktree, `"head"` resolves to that worktree's `HEAD`.

You can't set `worktree.baseRef` to a branch name. To start a worktree from a specific existing branch, [create it with git directly](#manage-worktrees-manually).

For a `"fresh"` base, Claude Code keeps `origin/HEAD` current:

* When the repository hasn't been fetched in the last 24 hours, Claude Code fetches the default branch. If the fetch fails or times out, the worktree starts from the locally cached ref.
* The fetch never waits for input in your terminal. It also counts as failed when git or ssh would ask for a password, a key passphrase, or confirmation of a new SSH host.
* If no remote is configured, or `origin/HEAD` isn't cached locally and can't be fetched, the worktree falls back to your current local `HEAD`.
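
The choice of base can be sketched as follows. `resolve_base_ref` is a hypothetical helper that models only the fallback order described above; it leaves out the fetch and reads the locally cached ref:

```bash
# Hypothetical helper. Usage: resolve_base_ref [fresh|head]
resolve_base_ref() {
  case "${1:-fresh}" in
    head)
      echo HEAD ;;
    fresh)
      # Prefer the cached origin/HEAD; fall back to local HEAD when it's missing
      if git rev-parse --verify --quiet refs/remotes/origin/HEAD >/dev/null; then
        echo origin/HEAD
      else
        echo HEAD
      fi ;;
    *)
      echo "baseRef must be fresh or head" >&2
      return 1 ;;
  esac
}
```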

This example sets new worktrees to branch from your local `HEAD`:

```json
{
  "worktree": {
    "baseRef": "head"
  }
}
```

### Branch from a pull request

To branch from a specific pull request or merge request, pass `--worktree` the number prefixed with `#`, a GitHub pull request URL, or a GitLab merge request URL such as `https://gitlab.com/group/repo/-/merge_requests/123`. Claude Code fetches that change's head commit from `origin` and creates the worktree at `.claude/worktrees/pr-<number>`. Quote the argument so your shell doesn't treat `#` as the start of a comment:

```bash
claude --worktree "#1234"
```

Claude Code ignores the host and repository in a URL you pass, and picks the fetch path by `origin`'s host:

* **github.com**: fetches `pull/<number>/head`
* **gitlab.com**: fetches `merge-requests/<number>/head`
* **GitHub Enterprise, self-managed GitLab, or any other host**: uses `pull/` for a pull request URL, `merge-requests/` for a merge request URL, and whichever exists for a `#` number. If both exist at different commits, follow the `Cannot use PR/MR #<number>` message.
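
The host rules above can be sketched as a lookup. `pr_fetch_paths` and the labels `pr-url`, `mr-url`, and `number` are hypothetical names for the three argument forms; the helper prints candidate paths and doesn't contact the remote:

```bash
# Hypothetical helper. Usage: pr_fetch_paths <origin-host> <pr-url|mr-url|number> <n>
pr_fetch_paths() {
  local host="$1" kind="$2" n="$3"
  case "$host:$kind" in
    github.com:*) echo "pull/$n/head" ;;
    gitlab.com:*) echo "merge-requests/$n/head" ;;
    *:pr-url)     echo "pull/$n/head" ;;
    *:mr-url)     echo "merge-requests/$n/head" ;;
    # A bare number on another host has two candidates
    *:number)     echo "pull/$n/head"; echo "merge-requests/$n/head" ;;
    *)            return 1 ;;
  esac
}

pr_fetch_paths gitlab.com number 123
# prints: merge-requests/123/head
```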

This fetch never waits for input in your terminal. If git or ssh would ask for a password, a key passphrase, or confirmation of a new SSH host, the fetch fails instead and Claude Code exits with an `Error creating worktree: Failed to fetch PR/MR #<number>` message. A key that `ssh-agent` holds still works, so load your key there and run `git fetch` once by hand to record a new host before you start.
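
To check ahead of time whether the ref is reachable without a prompt, you could query `origin` with prompting turned off. `can_reach_ref` is a hypothetical helper; disabling prompts through `GIT_TERMINAL_PROMPT` and ssh's `BatchMode` is an approximation, not necessarily how Claude Code runs its fetch:

```bash
# Hypothetical helper. Usage: can_reach_ref pull/1234/head
# Assumption: these two variables approximate a fetch that never prompts.
can_reach_ref() {
  GIT_TERMINAL_PROMPT=0 GIT_SSH_COMMAND='ssh -o BatchMode=yes' \
    git ls-remote --exit-code origin "refs/$1" >/dev/null
}
```

A nonzero exit status means the ref doesn't exist or git couldn't reach `origin` without input. `GIT_SSH_COMMAND` overrides any `core.sshCommand` you configured, so add your usual ssh options if you rely on one.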

### Copy gitignored files into worktrees

A worktree is a fresh checkout, so untracked files like `.env` or `.env.local` from your main repository are not present. To copy them automatically when Claude creates a worktree, add a `.worktreeinclude` file to your project root.

The file uses `.gitignore` syntax. Only files that match a pattern and are also gitignored are copied, so tracked files are never duplicated.

A pattern that starts with `**/` doesn't always reach into a directory that is gitignored as a whole. Claude Code copies files out of such a directory only when the directory itself matches the pattern, or when the first name after the `**/` is one of the names in the directory's path. For example, in `**/.claude/skills/*.md` that first name is `.claude`, so Claude Code copies the matching files out of an ignored `.claude/` directory.

To copy files out of an ignored directory that a `**/` pattern doesn't reach, name the directory in the pattern instead: write `vendor/**/config.json` rather than `**/config.json`. Before v2.1.239, Claude Code copied files out of a wholly ignored directory for a `**/` pattern only when the directory itself matched the pattern.

This `.worktreeinclude` copies two env files and a secrets config into each new worktree:

```text .worktreeinclude
.env
.env.local
config/secrets.json
```

This applies to every worktree Claude Code creates with git: `--worktree` worktrees, [subagent worktrees](#isolate-subagents-with-worktrees), and parallel sessions in the [desktop app](/docs/en/desktop#work-in-parallel-with-sessions). With a [`WorktreeCreate` hook](#non-git-version-control), copy the files inside the hook script.
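
To preview roughly which files qualify, you can apply the two conditions with git: the file matches a `.worktreeinclude` pattern, and it is gitignored. `preview_worktreeinclude` is a hypothetical helper, and it doesn't model the `**/` rule for wholly ignored directories, so it may list more files than Claude Code copies:

```bash
# Hypothetical helper. Usage: preview_worktreeinclude [repo-root]
preview_worktreeinclude() {
  local root="${1:-.}"
  # Untracked files matching .worktreeinclude, filtered to the gitignored ones.
  # check-ignore exits 1 when nothing is ignored, which is not an error here.
  git -C "$root" ls-files --others --ignored --exclude-from=.worktreeinclude |
    git -C "$root" check-ignore --stdin || [ $? -eq 1 ]
}
```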

### Reuse a worktree name

If a worktree with the name you pass to `--worktree` already exists, Claude Code opens it instead of creating a new one. If Claude Code stops with an error containing `belongs to a different repository` or `is a leftover worktree`, see [The worktree directory `belongs to a different repository`](#belongs-to-a-different-repository).

> [!WARNING]
>
> If you remove a worktree with `git worktree remove` and later reuse its name, Claude Code overwrites the `worktree-<name>` branch without checking for unmerged commits. Push or merge them first. If you've already lost commits, ask Claude to look for them with `git fsck --no-reflogs`.

When Claude Code opens an existing worktree, it either keeps the worktree at its old tip or resets it to the repository's default branch. The reset happens only with the default `"fresh"` [base](#choose-the-base-branch) and when all of these conditions hold:

* The [sandbox](/docs/en/sandboxing#filesystem-isolation) isn't restricting file writes in your session, and neither the worktree's nor the main checkout's `.claude` settings files enable the sandbox.
* The worktree has no uncommitted changes or untracked files that git reports. Gitignored files don't count.
* It is still on the branch Claude Code created for it.
* It has no commits of its own, or its work was merged: its remote branch is deleted and its non-merge commits are already on the default branch.

Claude Code skips the reset in other cases too, such as when it can't verify the worktree's state or the name is a pull request or merge request reference.

If you use the sandbox with the `"fresh"` base, run `git fetch origin`, then pass a new name to `--worktree` to start from the latest default branch.
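
Before you reuse the name of a removed worktree, you can check whether its leftover branch holds commits that would be overwritten. This is a minimal sketch with a hypothetical helper, `unmerged_worktree_commits`; it assumes your default branch is `main` unless you pass another, and it compares against your cached remote-tracking refs:

```bash
# Hypothetical helper. Usage: unmerged_worktree_commits <name> [default-branch]
# Assumption: the default branch is main unless given.
unmerged_worktree_commits() {
  local name="$1" base="${2:-main}"
  # Commits on worktree-<name> that neither the base nor any remote-tracking branch contains
  git --no-pager log --oneline "worktree-$name" --not "$base" --remotes --
}
```

Any output is a commit to push or merge before you reuse the name.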

### Replace worktree creation with a hook

Configure a [`WorktreeCreate` hook](/docs/en/hooks#worktreecreate) to replace the default `git worktree` logic entirely, including placing worktrees somewhere other than `.claude/worktrees/`. For a complete example, see [Non-git version control](#non-git-version-control).

## What worktrees share with the main checkout

A worktree gets its own files and branch, but it shares the following with the main checkout:

* **The repository's `.git` directory**: git commands in a worktree write to the main repository's shared `.git` directory. With the [sandbox](/docs/en/sandbox-reference#filesystem-isolation) enabled, commands such as `git commit` work in a session at the worktree's root, which is where `--worktree` starts one. By default, they [fail with an `index.lock` error if you run `claude` in a subdirectory of the worktree](/docs/en/sandbox-troubleshooting#git-index-lock).
* **Plugins**: in a CLI session, plugins installed at [project scope](/docs/en/plugins/loading#find-where-a-plugin-is-enabled) from the main checkout also load in a worktree of the same repository when the worktree's `.claude/settings.json` file enables them.
* **Permission approvals**: choosing "Yes, and don't ask again" for a Bash command in a worktree session saves the rule to the main checkout's `.claude/settings.local.json`. The rule applies in the main checkout and in every other worktree of the repository, and it survives the worktree's removal.

  On Windows and in the other cases where Claude Code [doesn't use the repository root](/docs/en/settings#where-claude-code-looks-for-each-file), the rule stays with that worktree. See [where approvals are saved](/docs/en/permissions#permission-system).
* **Untracked skills, agents, and commands**: when the worktree checkout has no `.claude/skills` directory at its root, for example because your `.claude/skills` is gitignored, Claude Code loads the main checkout's [project skills](/docs/en/skills#where-skills-live) in the worktree session. In a worktree with its own `.claude/skills` directory, only that copy loads.

  The same read-through covers `.claude/agents` and `.claude/commands`. For skills, the read-through requires Claude Code v2.1.277 or later.

All of these apply whether you create the worktree with `--worktree` or with `git worktree add`.
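
From inside a worktree, you can locate the shared pieces with git. `shared_paths` is a hypothetical helper; the approvals path it prints assumes the usual case where Claude Code saves rules at the main checkout's root:

```bash
# Hypothetical helper: run from any directory of a worktree.
shared_paths() {
  local main_root
  # git lists the main worktree first
  main_root=$(git worktree list --porcelain | sed -n '1s/^worktree //p')
  [ -n "$main_root" ] || return 1
  echo "shared git directory: $(cd "$(git rev-parse --git-common-dir)" && pwd -P)"
  # Assumption: not Windows or another case where the rule stays with the worktree
  echo "approvals file: $main_root/.claude/settings.local.json"
}
```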

### Worktree sessions from the desktop app

In a worktree session you start from the [desktop app](/docs/en/desktop#run-a-session-in-its-own-worktree), Claude Code uses both the main checkout and the worktree:

* **The main checkout's root**: Claude Code reads project configuration such as settings, hooks, skills, agents, commands, and [`.mcp.json`](/docs/en/mcp#project-scope) servers from this folder. Hook commands run in it, and `${CLAUDE_PROJECT_DIR}` points at it. See [where MCP servers start](/docs/en/desktop#where-mcp-servers-start-in-a-worktree-session).
* **The worktree**: `CLAUDE.md` files and `.claude/rules/` still load from this folder. In a hook, read the worktree's path from the [`cwd` input field](/docs/en/hooks#common-input-fields) to reach the files that Claude is working on.

Some of these sessions read project configuration and run hook commands in the worktree instead, such as an SSH session opened on a subfolder of the repository. `${CLAUDE_PROJECT_DIR}` then points at the worktree.
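
Because `${CLAUDE_PROJECT_DIR}` can point at either folder, a hook that needs Claude's files should read `cwd`. This sketch prints both values from a hook's input; `print_hook_paths` is a hypothetical helper and assumes `jq` is installed:

```bash
# Hypothetical helper: reads the hook's input JSON from stdin. Requires jq.
print_hook_paths() {
  local cwd
  cwd=$(jq -r '.cwd') || return 1
  echo "project dir: ${CLAUDE_PROJECT_DIR:-unset}"
  echo "cwd: $cwd"
}
```

Since `cwd` moves when Claude runs `cd`, a hook in a git worktree can recover the worktree root with `git -C "$cwd" rev-parse --show-toplevel`.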

## Manage worktrees manually

Create worktrees with Git directly when you need to check out a specific existing branch or place the worktree outside the repository.

Create a worktree on a new branch:

```bash
git worktree add ../project-feature-a -b feature-a
```

Create a worktree from an existing branch, replacing `fix-issue-456` with a branch that already exists in your repository:

```bash
git worktree add ../project-bugfix fix-issue-456
```

Start Claude in the worktree:

```bash
cd ../project-feature-a
claude
```

List your worktrees:

```bash
git worktree list
```

Remove one when you're done with it:

```bash
git worktree remove ../project-feature-a
```

See the [Git worktree documentation](https://git-scm.com/docs/git-worktree) for the full command reference.

## Non-git version control

Worktree isolation uses git by default. For SVN, Perforce, Mercurial, or other systems, configure [`WorktreeCreate` and `WorktreeRemove` hooks](/docs/en/hooks#worktreecreate) to provide custom creation and cleanup logic. Because the hook replaces the default git behavior, [`.worktreeinclude`](#copy-gitignored-files-into-worktrees) is not processed when you use `--worktree`. Copy any local configuration files inside your hook script instead.
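
The copy step inside a hook script might look like this sketch. `copy_local_config` is a hypothetical helper; it logs to stderr so that stdout stays free for the directory path the hook prints:

```bash
# Hypothetical helper. Usage: copy_local_config <source-dir> <worktree-dir> <file>...
copy_local_config() {
  local src="$1" dest="$2" file
  shift 2
  for file in "$@"; do
    [ -f "$src/$file" ] || continue  # skip files this checkout doesn't have
    mkdir -p "$dest/$(dirname "$file")" || return 1
    cp -p "$src/$file" "$dest/$file" || return 1
    echo "copied $file" >&2          # keep stdout clean for the hook's output
  done
}
```

Call it after the checkout succeeds and before the hook prints the new directory, passing files such as `.env` and `config/secrets.json`.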

This `WorktreeCreate` hook reads the worktree name from the JSON on stdin with `jq`, checks out a fresh SVN working copy, and prints the directory path so Claude Code can use it as the session's working directory. Add the configuration to your [`settings.json`](/docs/en/settings#where-settings-live):

```json
{
  "hooks": {
    "WorktreeCreate": [
      {
        "hooks": [
          {
            "type": "command",
            "command": "bash -c 'NAME=$(jq -r .name); DIR=\"$HOME/.claude/worktrees/$NAME\"; svn checkout https://svn.example.com/repo/trunk \"$DIR\" >&2 && echo \"$DIR\"'"
          }
        ]
      }
    ]
  }
}
```

Pair it with a `WorktreeRemove` hook to clean up when the session ends. See the [hooks reference](/docs/en/hooks#worktreeremove) for the input schema.
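
A cleanup script for the SVN example could delete only directories under the location the create hook uses. This is a sketch: `remove_hook_worktree` is a hypothetical helper, and the `worktree_path` field in the comment is the `WorktreeRemove` input field that holds the absolute path to the worktree being removed:

```bash
# Hypothetical helper: delete a directory only if it is under ~/.claude/worktrees/.
remove_hook_worktree() {
  local dir="$1"
  case "$dir" in
    *..*)
      echo "refusing path containing ..: $dir" >&2; return 1 ;;
    "$HOME/.claude/worktrees/"?*)
      rm -rf -- "$dir" ;;
    *)
      echo "refusing path outside the worktrees directory: $dir" >&2; return 1 ;;
  esac
}

# In the hook script (the input field is named worktree_path):
# remove_hook_worktree "$(jq -r .worktree_path)"
```

The helper deletes uncommitted work without asking, so add a status check for your version control system if you want to keep it.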

A `WorktreeCreate` hook also lets you run [`/batch`](/docs/en/commands#all-commands) outside a git repository. Each `/batch` subagent then publishes its change with your project's version-control commands and, when it can't open a pull request, reports what it published instead. Running `/batch` outside a git repository requires Claude Code v2.1.281 or later.

## Troubleshooting

Claude Code reports the errors below when it creates a worktree, enters one at startup, or returns a resumed session to one.

### Claude Code can't enter the worktree at startup

When Claude Code can't enter the worktree directory at startup, it prints an error naming the path and exits with code 1. This can happen when a [`WorktreeCreate` hook](/docs/en/hooks#worktreecreate) prints something other than the directory it created, or when the directory was deleted after it was set up.

### Worktree creation fails on a symlinked path

Claude Code refuses to create a worktree when `.claude`, `.claude/worktrees`, or the worktree directory itself is a symlink, and the error names the symlinked path. Remove the symlink and retry. Before v2.1.212, if the repository already contained a committed symlink at one of those paths, worktree creation followed it and could create files outside the repository.
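
To check those three paths before you start, a sketch like this works. `find_symlinked_paths` is a hypothetical helper:

```bash
# Hypothetical helper. Usage: find_symlinked_paths <repo-root> <worktree-name>
find_symlinked_paths() {
  local root="$1" name="$2" rel
  for rel in .claude .claude/worktrees ".claude/worktrees/$name"; do
    # -L is true when the path itself is a symlink
    if [ -L "$root/$rel" ]; then
      echo "$rel"
    fi
  done
}
```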

### A worktree Claude Code created has the original content of replaced objects

If your repository uses [`git replace`](https://git-scm.com/docs/git-replace), the files in a worktree that Claude Code creates hold the original objects' content rather than the replacements your `refs/replace/` entries name. Claude Code runs the git commands that check out the worktree's files with `GIT_NO_REPLACE_OBJECTS=1`, ignoring any value you exported for that variable.

To get the replaced content, [create the worktree yourself](#manage-worktrees-manually) with `git worktree add` and start Claude Code inside it.
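
To confirm that replacements explain a difference, you can print a committed file both ways. `compare_replaced` is a hypothetical helper:

```bash
# Hypothetical helper. Usage: compare_replaced <path-in-HEAD>
compare_replaced() {
  echo "with replacements:"
  env -u GIT_NO_REPLACE_OBJECTS git cat-file -p "HEAD:$1"
  # The same setting Claude Code uses when it checks out the worktree's files
  echo "without replacements:"
  GIT_NO_REPLACE_OBJECTS=1 git cat-file -p "HEAD:$1"
}
```

Run `git replace -l` to list the objects that have replacements.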

### Git LFS files are pointer files in a worktree Claude Code created

If you set up [Git LFS](https://git-lfs.com) with `git lfs install --local`, a worktree that Claude Code creates contains LFS pointer files instead of the real files, because the `--local` flag writes the LFS filter into the repository's own `.git/config` rather than your global git config. Any other [filter driver](https://git-scm.com/docs/gitattributes) defined in the repository's own config is skipped the same way. A plain `git lfs install` writes to your global config and isn't affected.

Claude Code skips the repository's own filter drivers when it creates a worktree because a filter driver is a shell command, and anything that can write to the repository, including Claude, could have put one there. Before v2.1.247, Claude Code ran those drivers during worktree creation.

To get the real files, run `git lfs pull` inside the worktree.
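To see which files are still pointers before or after the pull, you can look for the version line that starts an LFS pointer file. This sketch assumes pointers are smaller than 1024 bytes and that file names contain no newlines; `list_lfs_pointers` and the worktree name are hypothetical.

```bash
# Hypothetical helper: list files whose first line is the LFS pointer header.
# Assumptions: pointers are under 1024 bytes; no newlines in file names.
list_lfs_pointers() {
  find "$1" -name .git -prune -o -type f -size -1024c -print |
    while IFS= read -r file; do
      if head -n 1 "$file" | grep -qxF 'version https://git-lfs.github.com/spec/v1'; then
        printf '%s\n' "$file"
      fi
    done
}

# Hypothetical usage:
# list_lfs_pointers .claude/worktrees/feature-x
# git -C .claude/worktrees/feature-x lfs pull
```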

Worktree creation can also fail outright because of the repository's own git config. Each error has its own fix:

* **`Could not read the repository git config to neutralize filter drivers`**: Claude Code couldn't read the repository's `.git/config`, for example because of its permissions. Fix that and retry.
* **`The repository git config defines a filter driver whose name cannot be neutralized (contains "=" or a newline)`**: rename or remove that filter driver in `.git/config` and retry.
* **`The repository git config has a conditional include (includeIf)`**: move the settings the `includeIf` in `.git/config` pulls in directly into that file, remove the `includeIf`, and retry. An `includeIf` in your global git config doesn't trigger this.
* **`Git was not run: the repository's own git config sets <key>`**: the message names a key that points Git LFS at a program to run, such as `lfs.customtransfer.<name>.path` or `lfs.standalonetransferagent`. If that setting is yours, move it to your global git config. If you don't recognize it, remove it from the repository's git config, since a tool or checkout you don't trust may have written it. Retry once the key is gone from the repository's config.
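The keys behind these errors can be listed in one pass. This sketch reads only the repository's own config and covers just the keys named above, so it is not necessarily the full set Claude Code checks; `list_risky_config_keys` is a hypothetical name.

```bash
# Hypothetical helper: list filter, includeIf, and LFS program keys in .git/config.
# Assumption: only the keys named on this page matter; Claude Code may check more.
list_risky_config_keys() {
  # Git reports section and variable names in lowercase, so the pattern is lowercase.
  git -C "$1" config --local --name-only --get-regexp \
    '^(filter\.|includeif\.|lfs\.customtransfer\.|lfs\.standalonetransferagent)' ||
    echo "no matching keys, or the config could not be read"
}

# Usage from the repository root:
# list_risky_config_keys .
```

After you review a reported key, `git config --local --unset-all <key>` removes it from the repository's config.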

### Worktree creation fails in a partial clone

An error containing `This repository is a partial clone` means Claude Code couldn't fetch every git object the worktree's starting commit needs. Find the sentence in the message that ends in `try again` and take the step it describes. Then retry from the same shell: run `claude --worktree`, or start `claude` there and ask for the worktree again.
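If you aren't sure how the clone was set up, git's partial-clone settings show which remote supplies missing objects and which filter applies. This is a diagnostic sketch only and doesn't replace the step the message names; `show_partial_clone_config` is a hypothetical name.

```bash
# Hypothetical helper: print the config keys git uses to mark a partial clone.
show_partial_clone_config() {
  git -C "$1" config --local --get-regexp \
    '^(remote\..*\.(promisor|partialclonefilter)|extensions\.partialclone)$' ||
    echo "no partial-clone settings found"
}

# Usage from the repository root:
# show_partial_clone_config .
```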

### `Can only use --worktree in a git repository`

This error means you passed `--worktree` in a directory that isn't a git checkout, and no [`WorktreeCreate` hook](#non-git-version-control) is active.

* In a folder with no version control, run `git init` there, create a first commit, then retry.
* In a checkout of another version control system, set up the hook the message suggests.
* To work in the directory directly, start Claude without `--worktree`.
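For a folder with no version control, the setup can be sketched as follows. It assumes your git identity is already configured and that everything not covered by `.gitignore` is safe to commit; `prepare_repo` and the worktree name are hypothetical.

```bash
# Hypothetical helper: make sure a folder is a git checkout with at least one commit.
# Assumptions: user.name and user.email are set; unignored files are safe to commit.
prepare_repo() (
  cd -- "$1" || exit 1
  if [ "$(git rev-parse --is-inside-work-tree 2>/dev/null)" != "true" ]; then
    git init -q || exit 1
  fi
  # HEAD resolves only after the first commit exists.
  if ! git rev-parse -q --verify HEAD >/dev/null; then
    git add -A && git commit -q --allow-empty -m "Initial commit"
  fi
)

# Hypothetical usage:
# prepare_repo . && claude --worktree feature-x
```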

### The worktree directory `belongs to a different repository`

The errors `belongs to a different repository` and `is a leftover worktree` both mean that a directory already exists for the worktree name you passed, and git ties it to another location. This can happen after you copy or move a project.

Pass a different worktree name. If the directory has no work to keep and you didn't copy or move a project, you can remove the directory and retry the same name. After a copy or move, retrying the same name can fail with an `is already checked out` error.
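Before you remove anything, it can help to see where the directory points. A linked worktree's `.git` entry is a file whose `gitdir:` line names a path inside the owning repository's git directory, and this sketch prints that path; `show_worktree_owner` and the worktree name are hypothetical.

```bash
# Hypothetical helper: print the gitdir: path recorded in a worktree's .git file.
show_worktree_owner() {
  if [ -f "$1/.git" ]; then
    sed -n 's/^gitdir: //p' "$1/.git"
  else
    echo "no .git file in $1" >&2
    return 1
  fi
}

# Hypothetical usage from the main checkout:
# show_worktree_owner .claude/worktrees/feature-x
# git worktree list
```

A path under the project's old location suggests the directory came along with a copy or move.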

### Claude Code refuses to use a worktree

An error starting `Refusing to use <path> as an isolation worktree` means Claude Code checked the directory's git identity before adopting it as a session's or subagent's isolated checkout, and declined it. The check runs whether Claude Code is creating the worktree, entering an existing one, or reusing one from an earlier run.

In most cases the rest of the message says the directory's git metadata resolves into the main checkout: for example, its `.git` file points at the main repository's own `.git` directory, or git resolves its working tree to the main checkout through a `core.worktree` redirect. From such a directory, an ordinary git command such as `git reset --hard` would act on the main checkout instead of the worktree. Claude Code also refuses when the directory has a `.git` entry it can't read, rather than assuming the worktree is safe.

A directory with no git metadata at all, such as one your [`WorktreeCreate` hook](#non-git-version-control) creates, passes the check only when no git repository contains it. If the hook creates the directory inside a repository, git resolves it to that repository's checkout and Claude Code refuses it with the `git resolves its working tree to` message, so have the hook create its directories outside any repository.
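You can approximate these cases with `git rev-parse` to see how git resolves a directory. This is a rough sketch, not the check Claude Code runs; `describe_identity` and its output strings are hypothetical, and it assumes the second argument is the root of your main checkout.

```bash
# Hypothetical helper: describe how git resolves $1 relative to the main checkout $2.
# Assumption: $2 is the main checkout's root. This approximates the real check.
describe_identity() (
  dir=$(cd -- "$1" && pwd -P) || exit 1
  main=$(cd -- "$2" && pwd -P) || exit 1
  if ! top=$(git -C "$dir" rev-parse --show-toplevel 2>/dev/null); then
    echo "no working tree: outside any repository, or unreadable metadata"
    exit 0
  fi
  dir_git=$(git -C "$dir" rev-parse --absolute-git-dir)
  main_git=$(git -C "$main" rev-parse --absolute-git-dir)
  if [ "$top" = "$main" ]; then
    echo "working tree resolves to the main checkout"
  elif [ "$dir_git" = "$main_git" ]; then
    # A linked worktree has its own git directory, so equality is a warning sign.
    echo "uses the main checkout's git directory"
  elif [ "$top" != "$dir" ]; then
    echo "contained in another checkout: $top"
  else
    echo "has its own working tree and git directory"
  fi
)

# Hypothetical usage from the main checkout:
# describe_identity .claude/worktrees/feature-x .
```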

Claude Code leaves the refused directory in place, since it may hold work. Match the message's ending to its recovery below, whether it follows `Refusing to use <path>` or appears in a [resume message](#the-session-resumes-outside-its-worktree). Some endings occur only in resume messages:

* **Says `launch from the parent checkout` or `Run the resume from the project checkout`**: you launched Claude Code from inside the worktree. Launch from the main checkout instead; the worktree needs no recreation.
* **Says `it cannot be resumed or re-entered`**: nothing in this session vouches for the worktree from where you launched. Recreate the worktree, or resume from its parent checkout if it has one. The directory and its work remain on disk for manual recovery.
* **Says `it contains the protected checkout`**: the refused directory is a parent of your main checkout, such as your home directory. Don't delete it. Change the worktree path, such as the path your `WorktreeCreate` hook returns or the `EnterWorktree` target, so the worktree doesn't contain the checkout.
* **Says `the protected checkout <path> has a .git entry that could not be examined` or `has git metadata that could not be resolved`**: the problem is the main checkout's git metadata, not the worktree's. Don't delete the worktree, and ignore the message's trailing advice to recreate it, which doesn't apply to these two endings. Repair the main checkout, for example by fixing a permissions problem or a git `dubious ownership` refusal on its `.git`, and retry.

  Before v2.1.302, with git 2.56 or later, the `could not be resolved` ending also appeared when the `<path>` after `the protected checkout` held a stray `.git` file. Stray here means the path on that file's `gitdir:` line doesn't lead to a valid git repository. To recover, [update Claude Code](/docs/en/setup#update-claude-code) and retry. When that `gitdir:` path no longer exists, you can also delete the `.git` file and retry.
* **Says `its recorded path`**: if you can't open a folder on that path, restore your access to it. Otherwise recreate the worktree at a local path. Claude Code doesn't resume into a worktree at a network path.
* **Any other ending**: the message names the problem and its fix, such as removing a `core.worktree` redirect or recreating the worktree; follow it. If the message says the directory's git identity could not be verified, the directory may be healthy, so address the named cause before deleting it, for example a symbolic link in the worktree's path or git itself failing to run. When you do recreate, salvage any changes you need from the old directory first; it stays on disk.
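For the stray `.git` file case in the list above, this sketch tells you whether the `gitdir:` path is missing, invalid, or valid. It only reports and deletes nothing; `check_gitdir_file` and its output words are hypothetical.

```bash
# Hypothetical helper: classify the gitdir: target of a .git file in directory $1.
check_gitdir_file() (
  # Relative gitdir: paths resolve from the directory that holds the .git file.
  cd -- "$1" || exit 1
  if [ ! -f .git ]; then
    echo "no .git file"
    exit 0
  fi
  target=$(sed -n 's/^gitdir: //p' .git)
  if [ -z "$target" ]; then
    echo "no gitdir line"
  elif [ ! -e "$target" ]; then
    echo "missing"
  elif git --git-dir="$target" rev-parse --git-dir >/dev/null 2>&1; then
    echo "valid"
  else
    echo "invalid"
  fi
)

# Usage, with the <path> from the message:
# check_gitdir_file <path>
```

Only the `missing` result corresponds to the case where deleting the `.git` file is an option.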

### The session resumes outside its worktree

When you resume a session interactively and Claude Code can't return it to its worktree, Claude Code says so with one of the messages below. When Claude Code clears the worktree binding, it records the clear in the session transcript. If you [suppress transcript writes](/docs/en/sessions#where-transcripts-are-stored), the message says instead that the binding could not be cleared and that Claude Code will re-check the worktree on a later resume.

| Message starts with | What happened and what to do |
| :- | :- |
| `Your worktree <path> no longer exists` | The worktree directory was removed. The session continues in the current directory without isolation, and Claude Code clears the worktree binding. No action needed. |
| `Could not verify your worktree <path> this time` | Claude Code couldn't verify the worktree, usually for a transient reason; the binding is kept, and the session continues in the current directory without isolation. Resume again to retry; if it keeps happening, enter the worktree in a new session and match the refusal message under [Claude Code refuses to use a worktree](#claude-code-refuses-to-use-a-worktree), which can name the main checkout's metadata rather than the worktree's. |
| `Did not re-enter your worktree <path>` | Claude Code refused the worktree binding as unsafe; it clears the binding and the session continues without isolation. The message includes the specific refusal: match it under [Claude Code refuses to use a worktree](#claude-code-refuses-to-use-a-worktree), since the fix is recreation for some refusals and a path change for others. |
| `Could not re-enter your worktree <path>` | Claude Code couldn't vouch for the worktree from where you launched, most commonly because you launched from inside it; the binding is kept. The rest of the message names the fix; match it under [Claude Code refuses to use a worktree](#claude-code-refuses-to-use-a-worktree). |

In [non-interactive `-p` runs](/docs/en/headless) and the [Agent SDK](/docs/en/agent-sdk/sessions), the session continues without isolation when Claude Code prints a `Notice:` message on stderr. When it prints an `Error:` message, it refuses the resume and stops.

With `--output-format stream-json`, the refusal also arrives on stdout as a `result` message with subtype `error_during_execution` whose `errors` array carries the same text, so an Agent SDK application receives the reason rather than only a non-zero exit. Before v2.1.260, a worktree-resume refusal produced no `result` message.
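A script can pull that text out of the stream with `jq`. This sketch assumes each stdout line is one JSON message whose kind is in a `type` field; `print_resume_errors` and `run.jsonl` are hypothetical names.

```bash
# Hypothetical helper: read stream-json on stdin and print each error string.
# Assumption: the message kind is stored in a "type" field.
print_resume_errors() {
  jq -r 'select(.type == "result" and .subtype == "error_during_execution") | .errors[]?'
}

# Hypothetical usage with saved stdout from a run:
# print_resume_errors < run.jsonl
```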

The non-interactive messages are worded differently from the interactive messages in the table:

* `Error: cannot resume into worktree <path>: ...This session was not started.` for a refusal the table shows as `Did not re-enter`. Claude Code clears the worktree binding before exiting, and the error says so; the next time you resume the conversation, the session continues in the current directory without worktree isolation. Before v2.1.260, Claude Code didn't write the cleared binding, so every retry of the same resume failed with the same error.

  If you [suppress transcript writes](/docs/en/sessions#where-transcripts-are-stored), the clear can't be saved. The error then says the same command will be refused again, and names `--fork-session` and starting a new conversation as ways to continue without the worktree.
* `Error: could not verify worktree <path> for this resume, so the resume was aborted...` for `Could not verify`
* `Error: ...The worktree binding is kept.` for `Could not re-enter`
* `Notice: the worktree <path> for this session no longer exists...` or `was partly removed...` for a removed worktree; Claude Code prints it and continues the session, as an interactive resume does

The refusal ending embedded in each error is shared with the interactive notices, so it still matches its entry under [Claude Code refuses to use a worktree](#claude-code-refuses-to-use-a-worktree).
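When only stderr is available, the mapping from these messages to the table rows can be sketched with pattern matching. It assumes the quoted fragments stay stable across versions, which isn't guaranteed; `classify_resume_message` and the `removed` and `unknown` labels are hypothetical.

```bash
# Hypothetical helper: map a non-interactive message to its row in the table.
# Assumption: the quoted message fragments don't change between versions.
classify_resume_message() {
  case "$1" in
    "Error: cannot resume into worktree "*) echo "Did not re-enter" ;;
    "Error: could not verify worktree "*) echo "Could not verify" ;;
    "Error: "*"The worktree binding is kept."*) echo "Could not re-enter" ;;
    "Notice: "*"no longer exists"* | "Notice: "*"was partly removed"*) echo "removed" ;;
    *) echo "unknown" ;;
  esac
}
```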

In the stream-json result, [`startup_failure_reason`](/docs/en/agent-sdk/typescript#startup_failure_reason) is `worktree_unverified` for the `could not verify worktree` error and `worktree_resume_refused` for the `cannot resume into worktree` and `The worktree binding is kept` errors. An application can branch on it instead of matching the error text. Before v2.1.274, the result carried no `startup_failure_reason` field.
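A minimal sketch of that branching follows, assuming the message kind is in a `type` field and `jq` is installed. `worktree_failure_action`, its output words, and `run.jsonl` are hypothetical.

```bash
# Hypothetical helper: read stream-json on stdin and suggest a next step.
# Assumption: the message kind is stored in a "type" field.
worktree_failure_action() {
  reason=$(jq -r 'select(.type == "result") | .startup_failure_reason // empty' | tail -n 1)
  case "$reason" in
    worktree_unverified) echo "retry" ;;      # usually transient
    worktree_resume_refused) echo "inspect" ;; # read the refusal before resuming
    "") echo "none" ;;                         # no reason reported
    *) echo "other" ;;                         # some other startup failure
  esac
}

# Hypothetical usage with saved stdout from a run:
# worktree_failure_action < run.jsonl
```

The sketch doesn't retry `worktree_resume_refused` automatically, because after a `cannot resume into worktree` error the next resume runs without worktree isolation.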

## See also

Worktrees handle file isolation. The related pages below cover delegating work into those isolated checkouts, passing findings between them, and switching between the sessions you create:

* [Subagents](/docs/en/sub-agents): delegate work to isolated agents within a session
* [Cross-session messaging](/docs/en/cross-session-messaging): let the sessions in your worktrees pass findings to each other
* [Agent teams](/docs/en/agent-teams): coordinate multiple Claude sessions automatically
* [Manage sessions](/docs/en/sessions): name, resume, and switch between conversations
* [Run a Desktop session in its own worktree](/docs/en/desktop#run-a-session-in-its-own-worktree): worktree-backed sessions in the desktop app