# Set up Claude Code for your organization
Source: https://code.claude.com/docs/en/admin-setup

A decision map for administrators deploying Claude Code, covering API providers, managed settings, policy enforcement, usage monitoring, and data handling.

Claude Code enforces organization policy through managed settings that take precedence over local developer configuration. You deliver those settings from the Claude admin console, your mobile device management (MDM) system, or a file on disk. The settings control which tools, commands, servers, and network destinations Claude can reach.

This page walks through the deployment decisions in order. Each row in the table below links to its section on this page and to the reference pages for that area.

> [!NOTE]
>
> SSO, SCIM provisioning, and seat assignment are configured at the Claude account level. See the [Claude Enterprise Administrator Guide](https://claude.com/resources/tutorials/claude-enterprise-administrator-guide) and [seat assignment](https://support.claude.com/en/articles/11845131-use-claude-code-with-your-team-or-enterprise-plan) for those steps.

| Decision | What you're choosing | Reference |
| :- | :- | :- |
| [Choose your API provider](#choose-your-api-provider) | Where Claude Code authenticates and how it's billed | [Authentication](/docs/en/authentication), [Amazon Bedrock](/docs/en/amazon-bedrock), [Google Cloud's Agent Platform](/docs/en/google-vertex-ai), [Microsoft Foundry](/docs/en/microsoft-foundry) |
| [Decide how settings reach devices](#decide-how-settings-reach-devices) | How managed policy reaches developer machines | [Server-managed settings](/docs/en/server-managed-settings), [Delivery mechanisms](/docs/en/managed-settings#delivery-mechanisms) |
| [Decide what to enforce](#decide-what-to-enforce) | Which tools, commands, and integrations are allowed | [Permissions](/docs/en/permissions), [Sandboxing](/docs/en/sandboxing), [Sandbox policy](/docs/en/sandbox-admin-config) |
| [Set up usage visibility](#set-up-usage-visibility) | How you track spend and adoption | [Analytics](/docs/en/analytics), [Monitoring](/docs/en/monitoring-usage), [Costs](/docs/en/costs) |
| [Review data handling](#review-data-handling) | Data retention and compliance posture | [Data usage](/docs/en/data-usage), [Security](/docs/en/security) |

## Choose your API provider

Claude Code connects to Claude through one of several API providers. Your choice affects billing, authentication, which compliance posture you inherit, and which Claude Code features your developers can use.

| Provider | Choose this when |
| :- | :- |
| Claude for Teams / Enterprise | You want Claude Code and claude.ai under one subscription with no infrastructure to run. This is the default recommendation. |
| Claude Console | You're API-first or want pay-as-you-go billing |
| Amazon Bedrock | You want to inherit existing AWS compliance controls and billing |
| Google Cloud's Agent Platform | You want to inherit existing GCP compliance controls and billing |
| Microsoft Foundry | You want to inherit existing Azure compliance controls and billing |

[Cloud sessions](/docs/en/claude-code-on-the-web), [cloud scheduled tasks](/docs/en/routines), [Code Review](/docs/en/code-review), [Remote Control](/docs/en/remote-control), and the [Chrome extension](/docs/en/chrome) require a [Claude subscription](/docs/en/feature-availability#features-that-require-a-claude-subscription). If you deploy through Claude Console, Amazon Bedrock, Google Cloud's Agent Platform, or Microsoft Foundry, decide whether developers also need Claude for Teams or Enterprise seats to use those features.

To compare providers on billing, regions, and authentication, see the [enterprise deployment overview](/docs/en/third-party-integrations). Each provider's auth setup is in [Authentication](/docs/en/authentication).

Proxy and firewall requirements in [Network configuration](/docs/en/network-config) apply regardless of provider. If you want a single endpoint in front of multiple providers or centralized request logging, see [LLM gateway](/docs/en/llm-gateway).
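As a rough illustration of how the provider and proxy decisions end up as configuration, the sketch below builds an `env` block for a settings file. The variable names don't appear on this page, so treat them as assumptions and confirm them against each provider's page and [Network configuration](/docs/en/network-config). The short provider labels, the helper, and the proxy URL are hypothetical.

```python
import json

# Assumption: these variable names select the cloud provider. Confirm them on
# each provider's page. The dictionary keys are hypothetical labels.
PROVIDER_ENV = {
    "subscription": {},  # Claude for Teams / Enterprise: no provider switch assumed
    "console": {},       # Claude Console: no provider switch assumed
    "bedrock": {"CLAUDE_CODE_USE_BEDROCK": "1"},
    "google": {"CLAUDE_CODE_USE_VERTEX": "1"},
    "foundry": {"CLAUDE_CODE_USE_FOUNDRY": "1"},
}


def provider_settings(provider, https_proxy=None):
    """Hypothetical helper: return a settings fragment for one provider."""
    env = dict(PROVIDER_ENV[provider])  # copy; an unknown label raises KeyError
    if https_proxy:
        # Assumption: the proxy is read from HTTPS_PROXY, whichever provider you use.
        env["HTTPS_PROXY"] = https_proxy
    return {"env": env}


# Hypothetical proxy URL.
print(json.dumps(provider_settings("bedrock", "https://proxy.example.com:8080"), indent=2))
```

The proxy is a separate argument because network requirements apply regardless of provider. Credentials and regions are left out; they come from each provider's auth setup.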

## Decide how settings reach devices

Managed settings define organization policy. Claude Code checks the four sources in the table below in priority order; use the table to choose a delivery mechanism. [How Claude Code combines managed sources](/docs/en/managed-settings#precedence-within-the-managed-tier) explains which sources apply, what a policy helper changes, and how to compose every source.

| Mechanism | Delivery | Priority | Platforms |
| :- | :- | :- | :- |
| Server-managed | claude.ai admin console, or a self-hosted [Claude apps gateway](/docs/en/claude-apps-gateway) for gateway sign-ins | Highest | All |
| plist / registry policy | macOS: `com.anthropic.claudecode` plist; Windows: `HKLM\SOFTWARE\Policies\ClaudeCode` | High | macOS, Windows |
| File-based managed | macOS: `/Library/Application Support/ClaudeCode/managed-settings.json`; Linux and WSL: `/etc/claude-code/managed-settings.json`; Windows: `C:\Program Files\ClaudeCode\managed-settings.json` | Medium | All |
| Windows user registry | `HKCU\SOFTWARE\Policies\ClaudeCode` | Lowest | Windows only |
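If a deployment script writes the file-based policy, it has to pick the right path per platform. A minimal sketch using the paths from the table; the helper name is hypothetical, and it assumes the script runs on the target machine.

```python
import platform

# File-based managed settings paths, keyed by the value of platform.system().
MANAGED_SETTINGS_PATHS = {
    "Darwin": "/Library/Application Support/ClaudeCode/managed-settings.json",
    "Linux": "/etc/claude-code/managed-settings.json",  # WSL also reports "Linux"
    "Windows": r"C:\Program Files\ClaudeCode\managed-settings.json",
}


def managed_settings_path(system=None):
    """Hypothetical helper: return the policy file path for this or a given OS."""
    system = system or platform.system()
    if system not in MANAGED_SETTINGS_PATHS:
        raise ValueError(f"no managed settings path listed for {system!r}")
    return MANAGED_SETTINGS_PATHS[system]


print(managed_settings_path("Linux"))  # /etc/claude-code/managed-settings.json
```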

Claude Code fetches server-managed settings at startup and refreshes them hourly during the session, so you have no endpoint infrastructure to deploy. Delivery through the claude.ai admin console requires a Claude for Teams or Enterprise plan. Deployments on Amazon Bedrock, Google Cloud's Agent Platform, or Microsoft Foundry can get the same remote delivery by running a [Claude apps gateway](/docs/en/claude-apps-gateway), or they can use one of the file-based or OS-level mechanisms instead.

If you set your provider or gateway at claude.ai under [**Organization settings > Desktop 3P**](https://claude.ai/admin-settings/desktop-deployment), see [which settings take priority](https://claude.com/docs/third-party/claude-desktop/admin-console-claude-code#which-settings-take-priority) in the Enterprise Admin Console guide.

If your organization mixes providers, configure [server-managed settings](/docs/en/server-managed-settings) for claude.ai users plus a [file-based or plist/registry fallback](/docs/en/managed-settings#delivery-mechanisms) so other users still receive managed policy.

The plist and HKLM registry locations work with any provider and resist tampering because they require admin privileges to write. The Windows user registry at HKCU is writable without elevation, so treat it as a convenience default rather than an enforcement channel.

By default, WSL reads only the Linux file path at `/etc/claude-code`. To extend your Windows registry and `C:\Program Files\ClaudeCode` policy to WSL on the same machine, set [`wslInheritsWindowsSettings: true`](/docs/en/settings-reference#wslinheritswindowssettings) in either of those admin-only Windows sources.
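For the file-based Windows source, one way to add the key without disturbing existing policy is to parse the file, set the key, and write it back. This sketch assumes the key sits at the top level of `managed-settings.json`; the helper and the sample policy are hypothetical.

```python
import json


def enable_wsl_inheritance(settings_text):
    """Hypothetical helper: add the WSL key to existing managed settings JSON."""
    settings = json.loads(settings_text)
    # Assumption: the key is a top-level boolean. All other keys are preserved.
    settings["wslInheritsWindowsSettings"] = True
    return json.dumps(settings, indent=2)


# Hypothetical contents of C:\Program Files\ClaudeCode\managed-settings.json.
existing = '{"permissions": {"deny": ["WebFetch"]}}'
print(enable_wsl_inheritance(existing))
```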

Whichever mechanism you choose, managed values take precedence over user and project settings, apart from a few security-sensitive [exceptions](/docs/en/settings#exceptions-to-managed-settings-precedence). Array settings such as `permissions.allow` and `permissions.deny` merge entries from [lower-precedence settings](/docs/en/settings#lists-merge-instead-of-overriding) into [the managed settings that apply](/docs/en/managed-settings#how-claude-code-combines-managed-sources), so developers can extend managed lists but not remove from them. For `fallbackModel`, `availableModels`, and [`modelPicker`](/docs/en/settings-reference#modelpicker), the managed value replaces lower layers rather than merging.
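These precedence rules can be modeled in a few lines. The sketch below is a simplified mental model, not Claude Code's implementation: it ignores the security-sensitive exceptions. The model names are placeholders.

```python
# Keys whose managed value replaces lower layers instead of merging.
REPLACED_KEYS = {"fallbackModel", "availableModels", "modelPicker"}


def merge(managed, lower):
    """Hypothetical model: combine managed settings with one lower layer."""
    result = dict(lower)  # keys that only the lower layer sets survive
    for key, value in managed.items():
        below = lower.get(key)
        if key in REPLACED_KEYS:
            result[key] = value
        elif isinstance(value, dict) and isinstance(below, dict):
            # Step into "permissions" to reach array settings such as permissions.deny.
            result[key] = merge(value, below)
        elif isinstance(value, list) and isinstance(below, list):
            # Managed entries always stay; lower layers can only add.
            result[key] = value + below
        else:
            result[key] = value  # any other managed value wins outright
    return result


# "model-a" and "model-b" are placeholder names.
managed = {"permissions": {"deny": ["WebFetch"]}, "availableModels": ["model-a"]}
user = {"permissions": {"deny": ["Bash"]}, "availableModels": ["model-b"]}

effective = merge(managed, user)
print(sorted(effective["permissions"]["deny"]))  # ['Bash', 'WebFetch']
print(effective["availableModels"])              # ['model-a']
```

In this model the developer's `Bash` entry extends the deny list, while their `availableModels` value is discarded.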

### WSL sessions in Claude Code Desktop

On Windows, [Claude Code Desktop can run Code sessions inside a WSL 2 distribution](/docs/en/desktop-wsl). The session's Claude Code process runs inside the distribution, so it resolves managed settings through the WSL discovery path above: Windows-only sources don't reach it unless `wslInheritsWindowsSettings: true` is deployed.

Claude Desktop turns off WSL sessions by default on devices it detects as organization-managed, for example when `C:\Program Files\ClaudeCode\managed-settings.json` exists. To turn them on, deploy a Windows registry policy, which requires Claude Desktop v1.19367.0 or later:

* Create a value named `disableWslSessions` under `HKLM\SOFTWARE\Policies\Claude` and set it to the `REG_SZ` string `false` or the `REG_DWORD` `0`. This value sits under the Claude Desktop policy key, separate from the `ClaudeCode` key that carries managed settings. Deploy the value under HKLM, which requires administrator privileges to write. A value under HKCU doesn't enable WSL sessions.
* Leave `C:\Program Files\ClaudeCode\managed-settings.json` in place if you deploy it. Once `disableWslSessions` is `false` under HKLM, Desktop allows WSL sessions even though that file is present.

Desktop reads the policy each time a WSL session starts, so you don't need to restart the app after deploying it.
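To try the policy on a single test device before rolling it out through MDM, you can set the value with the Windows `reg add` command. A minimal sketch using the `REG_DWORD` form; the helper names are hypothetical, and applying the command assumes an elevated Windows session.

```python
import subprocess


def wsl_policy_command():
    """Hypothetical helper: build the reg.exe arguments that allow WSL sessions."""
    return [
        "reg", "add", r"HKLM\SOFTWARE\Policies\Claude",  # Desktop key, not ClaudeCode
        "/v", "disableWslSessions",
        "/t", "REG_DWORD",
        "/d", "0",  # 0 means WSL sessions are not disabled
        "/f",       # overwrite an existing value without prompting
    ]


def apply_wsl_policy():
    """Run the command. Assumes Windows and administrator privileges."""
    subprocess.run(wsl_policy_command(), check=True)


# Print the command for review; call apply_wsl_policy() to change the registry.
print(" ".join(wsl_policy_command()))
```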

If a device still refuses WSL sessions, open **Help > Troubleshooting > Show Logs in File Explorer** in Claude Desktop on that device. This saves a copy of the app's log folder to Downloads. Search `main.log` in that copy for `[wslPolicyGate] denying WSL session`. The reason for the denial follows in parentheses, such as `(cli-file-present)`.
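If you collect logs from several devices, a short script can pull out the denial reasons. This sketch assumes the reason is the first parenthesized text after the marker on the same line and that the log is UTF-8; the helper name is hypothetical.

```python
import re
import sys
from pathlib import Path

# Assumption: the reason is the first "(...)" after the marker on the same line.
DENIAL = re.compile(r"\[wslPolicyGate\] denying WSL session.*?\(([^)]+)\)")


def denial_reasons(log_text):
    """Hypothetical helper: return every denial reason, in log order."""
    return DENIAL.findall(log_text)


if __name__ == "__main__" and len(sys.argv) > 1:
    # Pass the path to the copied main.log as the first argument.
    text = Path(sys.argv[1]).read_text(encoding="utf-8", errors="replace")
    for reason in denial_reasons(text):
        print(reason)
```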

After WSL sessions are enabled, extend your managed settings to them:

* Deploy `wslInheritsWindowsSettings: true` through the HKLM registry or the `C:\Program Files\ClaudeCode` file so WSL sessions inherit the same policy as host sessions.
* To verify that the settings apply, run `/status` in the [Claude Code CLI](/docs/en/quickstart) inside the WSL distribution and read the `Setting sources` line. To interpret the line, see [Read the source in /status](/docs/en/managed-settings#read-the-source-in-/status).

If you set Claude Desktop's [`allowedWorkspaceFolders`](https://claude.com/docs/third-party/claude-desktop/configuration#allowedworkspacefolders) key, read its `path` field's details for how the list applies to WSL sessions.

Processes inside the WSL 2 utility VM aren't visible to Windows-side endpoint detection sensors. To observe in-distro process and file activity, check your endpoint detection vendor's WSL guidance for a Linux sensor you can run inside the distribution and the exclusions it needs. To record Claude Code's tool calls in WSL sessions, set up [OpenTelemetry events](/docs/en/monitoring-usage#administrator-configuration).

## Decide what to enforce

Managed settings can lock down tools, turn on sandboxing, restrict MCP servers and plugin sources, and control which hooks run. Each row in the following table lists a control and the setting keys that drive it.

| Control | What it does | Key settings |
| :- | :- | :- |
| [Permission rules](/docs/en/permissions) | Allow, ask for, or deny specific tools and commands | `permissions.allow`, `permissions.ask`, `permissions.deny` |
| [Permission lockdown](/docs/en/permissions#managed-only-settings) | Limit which [permission rules](/docs/en/settings-reference#allowmanagedpermissionrulesonly) from developers' settings apply. Disable `--dangerously-skip-permissions` | `allowManagedPermissionRulesOnly`, `permissions.disableBypassPermissionsMode` |
| [Starting permission mode](/docs/en/permission-modes#which-mode-a-session-starts-in) | Override the built-in permission mode that your developers' terminal sessions start in, or remove auto mode. [Switch permission modes](/docs/en/permission-modes#switch-permission-modes) lists when the VS Code extension reads a `defaultMode` you set | `permissions.defaultMode`, `permissions.disableAutoMode` |
| [Sandboxing](/docs/en/sandboxing) | OS-level filesystem and network isolation with domain allowlists | `sandbox.enabled`, `sandbox.network.allowedDomains` |
| [Managed policy CLAUDE.md](/docs/en/memory#deploy-organization-wide-claude-md) | Organization-wide behavioral guidance for Claude rather than a client-enforced rule | File at the managed policy path |
| [MCP server control](/docs/en/managed-mcp) | Restrict which MCP servers users can add or connect to, deploy a fixed set, or provide remote servers to every user alongside their own | `allowedMcpServers`, `deniedMcpServers`, `allowManagedMcpServersOnly`, `managedMcpServers`, or a deployed `managed-mcp.json` file |
| [Plugin marketplace control](/docs/en/plugins/org#restrict-what-users-can-install) | Restrict which marketplace sources users can add and install from, and reject the CLI flags that sideload plugins, agents, and MCP servers for a single run. Block [`command` plugin sources](/docs/en/plugins/marketplace-reference#command-plugin-source), and allowlist which marketplaces' plugins can be suggested in the terminal | `strictKnownMarketplaces`, `blockedMarketplaces`, `disableSideloadFlags`, `disableCommandPluginSources`, `pluginSuggestionMarketplaces` |
| [Customization lockdown](/docs/en/settings-reference#strictpluginonlycustomization) | Block skills, agents, hooks, and MCP servers from user and project sources. Locking skills also stops the [skills your developers enable on claude.ai](/docs/en/skills#where-synced-skills-load) from syncing | `strictPluginOnlyCustomization` |
| [Disable claude.ai sync](/docs/en/settings-reference#syncclaudeaiskills) | Stop terminal sessions from downloading the [skills](/docs/en/skills#how-synced-skills-behave) and [plugins](/docs/en/plugins/loading#synced-plugins) your developers enable on claude.ai. If you turn off the **Plugins and skills** setting for your organization on claude.ai, Claude Code stops syncing both. On v2.1.273 or later, it also removes the ones it already synced. To stop syncing skills or plugins while keeping that setting on, set the matching key to `false` in managed settings | `syncClaudeAiSkills`, `syncClaudeAiPlugins` |
| [Hook restrictions](/docs/en/settings-reference#allowmanagedhooksonly) | Restrict which hooks run and restrict HTTP hook URLs; see [what runs under `allowManagedHooksOnly`](/docs/en/settings-reference#what-runs-under-allowmanagedhooksonly) for the full effect list | `allowManagedHooksOnly`, `allowedHttpHookUrls` |
| [Login method enforcement](/docs/en/settings-reference#forceloginmethod) | Restrict login to a specific method. The restriction applies across the VS Code extension, Agent SDK, `claude setup-token`, and `/install-github-app`. Don't rely on a `claudeai` or `console` value to block other logins at the terminal's interactive login screen, reached by `/login` or first-run onboarding. Before v2.1.212, only terminal logins applied this key or `forceLoginOrgUUID` | `forceLoginMethod` |
| [Login organization enforcement](/docs/en/settings-reference#forceloginorguuid) | Restrict claude.ai logins to your organization in the terminal, VS Code extension, and Agent SDK. Don't rely on this key to restrict the organization for Claude Console logins. Claude Code doesn't check it for [gateway](/docs/en/claude-apps-gateway) sign-in | `forceLoginOrgUUID` |
| [Credentials the login keys block](/docs/en/authentication#restrict-login-to-your-organization) | With either key set, sessions authenticated by `ANTHROPIC_API_KEY`, `ANTHROPIC_AUTH_TOKEN`, or `apiKeyHelper` are blocked at startup. Cloud provider sessions aren't affected unless one of those credentials, or an API key saved by an earlier Claude Console login, is also present | `forceLoginMethod`, `forceLoginOrgUUID` |
| [Provider restrictions](/docs/en/settings-reference#allowedproviders) | Limit which API providers a machine may use. Set the key in [endpoint-managed settings](/docs/en/managed-settings#choose-a-delivery-mechanism). Requires Claude Code v2.1.285 or later | `allowedProviders` |
| [Disable agent view](/docs/en/agent-view#how-background-sessions-are-hosted) | Turn off `claude agents`, `--bg`, `/background`, and the on-demand supervisor | `disableAgentView` |
| [Configure the corporate launcher](/docs/en/corporate-launcher) | Prefix the [background-agent supervisor](/docs/en/agent-view#how-background-sessions-are-hosted), its workers, and the [other covered background processes](/docs/en/corporate-launcher#what-the-launcher-covers) with a required corporate launcher instead of turning agent view off | `processWrapper` |
| [Model restrictions](/docs/en/model-config#restrict-model-selection) | `availableModels` filters which models appear in the picker. Adding `enforceAvailableModels` also constrains the auto-selected default model. See [surface coverage](/docs/en/model-config#surface-coverage) for how this setting reaches the CLI, web, and IDE | `availableModels`, `enforceAvailableModels` |
| [Effort cap](/docs/en/settings-reference#maxeffortlevel) | Cap the [effort level](/docs/en/model-config#adjust-effort-level) for every model or per model, on every provider | `maxEffortLevel` |
| [Version floor](/docs/en/settings-reference#minimumversion) | Prevent auto-update from installing below an org-wide minimum | `minimumVersion` |
| [Required version range](/docs/en/settings-reference#requiredminimumversion) | Refuse to start when the running version is outside an org-approved range | `requiredMinimumVersion`, `requiredMaximumVersion` |
| [Telemetry opt-out](/docs/en/data-usage#telemetry-services) | Turn off Anthropic-bound usage metrics, error reports, and surveys on every device | `env` with `CLAUDE_CODE_DISABLE_NONESSENTIAL_TRAFFIC` set to `1`; the linked section lists the per-category variables |
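The dotted names in the table correspond to nested objects in the settings JSON. The sketch below expands a few of them into a starter policy. The key names come from the table, but the value shapes (booleans, the string `"disable"`, the `Read(./.env)` rule syntax) are assumptions to check in [All settings](/docs/en/settings-reference). The helper and the domain are hypothetical, and the selection is an example rather than a recommended baseline.

```python
import json


def nest(flat):
    """Hypothetical helper: turn {"a.b": 1} into {"a": {"b": 1}}."""
    root = {}
    for dotted, value in flat.items():
        *parents, leaf = dotted.split(".")
        node = root
        for part in parents:
            node = node.setdefault(part, {})
        node[leaf] = value
    return root


# Assumption: value shapes below match the settings reference; verify each one.
policy = nest({
    "permissions.deny": ["Read(./.env)"],                   # assumed rule syntax
    "permissions.disableBypassPermissionsMode": "disable",  # assumed value
    "allowManagedPermissionRulesOnly": True,
    "allowManagedHooksOnly": True,
    "sandbox.enabled": True,
    "sandbox.network.allowedDomains": ["git.example.com"],  # hypothetical domain
    "env.CLAUDE_CODE_DISABLE_NONESSENTIAL_TRAFFIC": "1",
})

print(json.dumps(policy, indent=2))
```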

If your members sign in through claude.ai or the Anthropic API and you're on a Claude Enterprise plan, you can also govern models from your organization's admin settings without deploying anything:

* [Organization model restrictions](/docs/en/model-config#organization-model-restrictions): disable individual models. Enforced server-side.
* [Organization default model](/docs/en/model-config#organization-default-model): set which model new sessions start on. Members can still switch models. To return them to your default, turn on the override that section describes. To limit which models they can pick, use [organization model restrictions](/docs/en/model-config#organization-model-restrictions).
* [Organization effort limits](/docs/en/model-config#organization-effort-limits): cap effort levels per role.

None of these three admin-settings controls reach sessions on Amazon Bedrock, Google Cloud's Agent Platform, Microsoft Foundry, or [Claude Platform on AWS](/docs/en/claude-platform-on-aws). On those providers, use managed settings instead: `availableModels` for restrictions, `model` for a default, and [`maxEffortLevel`](/docs/en/settings-reference#maxeffortlevel) for an effort cap.
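A minimal sketch of the managed-settings equivalent for those providers. It assumes `availableModels` takes a list and that `maxEffortLevel` accepts a single string for all models; the model names, the `"medium"` value, the helper, and its consistency check are illustrative assumptions.

```python
import json


def model_policy(allowed, default, max_effort):
    """Hypothetical helper: build the three model-governance keys together."""
    # Local sanity check, not a Claude Code rule: keep the default selectable.
    if default not in allowed:
        raise ValueError(f"default {default!r} is not in the allowed list")
    return {
        "availableModels": list(allowed),  # restriction
        "model": default,                  # default for new sessions
        "maxEffortLevel": max_effort,      # assumption: one string caps every model
    }


# Placeholder model names and an assumed effort value; substitute your own.
print(json.dumps(model_policy(["model-a", "model-b"], "model-a", "medium"), indent=2))
```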

[Cloud sessions](/docs/en/claude-code-on-the-web) have their own admin surfaces on claude.ai:

* **Cloud environments page**: Owners create [organization-shared environments](/docs/en/cloud-environments#organization-shared-environments) that set the [network access level](/docs/en/cloud-environments#network-access), environment variables, and setup script for members' cloud sessions. Owners can also [turn off personal environments](/docs/en/cloud-environments#turn-off-personal-environments) there.
* **Default environment**: Owners choose the organization's default environment separately, at [claude.ai/admin-settings/claude-code](https://claude.ai/admin-settings/claude-code).
* **Git providers page**: see [Connected GitHub accounts](#connected-github-accounts) for the GitHub accounts linked to your organization.
* **Projects page**: Owners [turn Projects on or off](/docs/en/claude-projects#turn-projects-on-for-your-organization) for the organization.

Permission rules and sandboxing cover different layers. Denying WebFetch blocks Claude's fetch tool, but if Bash is allowed, `curl` and `wget` can still reach any URL. Bash sandboxing can limit which hosts those commands reach, but it [isn't a security boundary](/docs/en/sandboxing).
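One way to layer the two controls is to deny the fetch tool and the obvious download commands, then let the sandbox limit hosts for whatever else Bash runs. In this sketch the `Bash(curl *)` pattern syntax is an assumption to confirm in [Permissions](/docs/en/permissions), and the helper and domain are hypothetical.

```python
import json


def egress_policy(allowed_domains):
    """Hypothetical helper: combine permission rules with a sandbox allowlist."""
    return {
        "permissions": {
            # Layer 1: block the fetch tool and two named commands.
            # Assumption: "Bash(<command> *)" matches the command with any arguments.
            "deny": ["WebFetch", "Bash(curl *)", "Bash(wget *)"],
        },
        "sandbox": {
            # Layer 2: limit which hosts other sandboxed Bash commands can reach.
            "enabled": True,
            "network": {"allowedDomains": sorted(set(allowed_domains))},
        },
    }


print(json.dumps(egress_policy(["packages.example.com"]), indent=2))  # hypothetical domain
```

The deny list names only two commands, so any other program that makes network requests is left to the sandbox layer.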

For the threat model these controls defend against, see [Security](/docs/en/security).

### Connected GitHub accounts

On Team and Enterprise plans, [**Organization settings > Git providers**](https://claude.ai/admin-settings/source-control) shows which GitHub organizations are linked through the [Claude GitHub App](https://github.com/apps/claude). Claude Code, [Claude Tag](https://claude.com/docs/claude-tag/admins/configure-github), and Claude Security share these links. To open the page, you need an [Owner role](/docs/en/server-managed-settings#access-control) or the [Claude Ship Admin permission](/docs/en/claude-ship#delegate-claude-ship-administration) in your Claude organization.

On Enterprise plans, the [Compliance API](https://platform.claude.com/docs/en/api/compliance/activities/list) activity types for linking and unlinking are `github_app_installation_linked` and `github_app_installation_unlinked`.
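To audit link changes, you could filter fetched activities on those two types. This sketch leaves out the API call and assumes each activity is a JSON object with a `type` field; that field name, the helper, and the sample records are hypothetical, so check the Compliance API reference for the real schema.

```python
LINK_ACTIVITY_TYPES = {
    "github_app_installation_linked",
    "github_app_installation_unlinked",
}


def github_link_changes(activities):
    """Hypothetical helper: keep only link and unlink activities, in input order."""
    # Assumption: the activity type is stored under a "type" field.
    return [a for a in activities if a.get("type") in LINK_ACTIVITY_TYPES]


# Hypothetical records standing in for a parsed API response.
activities = [
    {"type": "github_app_installation_linked"},
    {"type": "some_other_activity"},
    {"type": "github_app_installation_unlinked"},
]
print(len(github_link_changes(activities)))  # 2
```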

#### Link a GitHub account

By default, someone can link an account from the [Git providers page](https://claude.ai/admin-settings/source-control) or by connecting GitHub to Claude:

* **Owner connection**: an Owner or [Claude Ship admin](/docs/en/claude-ship#delegate-claude-ship-administration) clicks the **Connect** or **Add organization** button in the GitHub section, then installs the app on an organization that they own.
* **Member connection**: when a member [signs in with GitHub](/docs/en/web-quickstart#connect-github), Claude can link the accounts that they own where the app is already installed, including their personal account.

#### End a link to a GitHub account

With an [Owner role](/docs/en/server-managed-settings#access-control), you can end these links:

* **GitHub organization**: on the [Git providers page](https://claude.ai/admin-settings/source-control), open the organization's row menu and select the **Unlink from this workspace** option. The Claude GitHub App stays installed. To keep the organization from being linked again, [limit which accounts can be linked](#limit-which-github-accounts-can-be-linked) or uninstall the app from it on GitHub.
* **Personal account**: have the account's owner uninstall the app from it. If you [limit which accounts can be linked](#limit-which-github-accounts-can-be-linked), you can see linked personal accounts on the Git providers page and unlink them yourself.

#### Limit which GitHub accounts can be linked

To restrict which github.com organizations and personal accounts can be linked to your Claude organization, allow the ones you approve and turn on **Only allowed accounts can be linked**. For example, if you allow only `example-corp`, neither members nor Owners can link a member's personal account. Accounts that are already linked keep working until you unlink them, even if they aren't allowed.

When an account is linked, Claude can act on its repositories as the Claude GitHub App, for features such as [Code Review](/docs/en/code-review) and Claude Tag. Members can still connect GitHub to Claude while the setting is on. Their own cloud sessions use [each member's GitHub access](/docs/en/claude-code-on-the-web#github-authentication-options), so don't rely on this setting to limit which repositories those sessions reach.

**1. Allow organizations**

On a Team or Enterprise plan, an [Owner](/docs/en/server-managed-settings#access-control) can set this up. Open the GitHub section of [**Organization settings > Git providers**](https://claude.ai/admin-settings/source-control) in your browser and click **Choose organizations**. Select the organizations you approve in the table and click **Allow**. Include ones that are already linked, because they aren't allowed automatically.

**2. Allow other accounts by name**

To allow a personal account, or an organization that isn't in the table, click **Allow by name** and enter its GitHub username or organization name. If prompted, connect your own GitHub account first. You don't link any accounts by connecting from that prompt.

**3. Turn on the setting**

Above the table, turn on **Only allowed accounts can be linked**, which is off by default.

**4. Unlink accounts you don't approve**

When you unlink an account, features such as Code Review stop working on its repositories for your Claude organization. Scheduled tasks that a [Claude agent identity](https://claude.com/docs/claude-tag/concepts/agent-identity) runs on those repositories turn off. Members' own [cloud scheduled tasks](/docs/en/routines) stay on.

If your organization runs [Claude Approvals](/docs/en/approvals) on the account's repositories, [turn off Approvals](/docs/en/approvals-setup#turn-off-approvals) there before you unlink, or a required check can block merges.

To see the accounts that aren't allowed, expand **Not allowed** for organizations and **Linked personal accounts** for personal accounts. Select the linked accounts to remove and click **Unlink**, or click **Allow** for the ones to keep.

**5. Get allowed accounts linked**

If an allowed account shows **Not linked**, ask someone who owns it on GitHub to link it through an [Owner or member connection](#connected-github-accounts). For a member connection, have them [install the Claude GitHub App](https://github.com/apps/claude/installations/new) on the account first.

To take an account off the allowed list and keep its link, select it under **Allowed** and click **Disallow**. If you unlink an allowed account, it also comes off the allowed list.
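Allowed and linked are two separate states, which is easy to lose track of. The sketch below models the rules in this section as two sets. It is a hypothetical model for reasoning about the page's behavior, not an API; the class, its methods, and the `dev-personal` account name are invented for illustration.

```python
from dataclasses import dataclass, field


@dataclass
class GitHubLinks:
    """Hypothetical model of the allowed and linked account lists."""

    restricted: bool = False  # "Only allowed accounts can be linked", off by default
    allowed: set = field(default_factory=set)
    linked: set = field(default_factory=set)

    def link(self, account):
        # With the setting on, only allowed accounts can be newly linked.
        if self.restricted and account not in self.allowed:
            return False
        self.linked.add(account)
        return True

    def disallow(self, account):
        self.allowed.discard(account)  # an existing link is kept

    def unlink(self, account):
        self.linked.discard(account)
        self.allowed.discard(account)  # unlinking also removes the allowance

    def needs_review(self):
        """Accounts that are still linked but aren't allowed."""
        return sorted(self.linked - self.allowed)


links = GitHubLinks()
links.link("dev-personal")         # hypothetical account, linked before the restriction
links.allowed.add("example-corp")
links.restricted = True
links.link("example-corp")
print(links.needs_review())        # ['dev-personal']
```

In this model, turning on the setting removes nothing: `dev-personal` stays linked until someone unlinks it.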

## Set up usage visibility

The following table shows what each monitoring capability gives you and where it's available:

| Capability | What you get | Availability | Where to start |
| :- | :- | :- | :- |
| Usage monitoring | OpenTelemetry export of sessions, tools, and tokens | All providers | [Monitoring usage](/docs/en/monitoring-usage) |
| Analytics dashboard | Teams / Enterprise: adoption and contribution metrics with a leaderboard; Console: per-user usage and spend metrics | Teams / Enterprise at [claude.ai/analytics](https://claude.ai/analytics/claude-code), Console at [platform.claude.com/claude-code](https://platform.claude.com/claude-code) | [Analytics](/docs/en/analytics) |
| Programmatic reporting | Per-user usage and cost data over an API | [Enterprise Analytics API](https://platform.claude.com/docs/en/api/admin/analytics) for Enterprise, [Claude Code Analytics API](https://platform.claude.com/docs/en/build-with-claude/claude-code-analytics-api) for Console | [Costs](/docs/en/costs#manage-costs-for-your-organization) |
| Spend controls | Spend limits and rate limits | [Organization settings](https://claude.ai/admin-settings/usage) for Teams / Enterprise, organization and workspace limits for Console; on third-party clouds, cloud budget controls or a [Claude apps gateway](/docs/en/claude-apps-gateway) with per-user [spend limits](/docs/en/claude-apps-gateway-spend-limits) | [Costs](/docs/en/costs#manage-costs-for-your-organization) |

On Team and Enterprise plans, per-user usage and spend numbers come from the [spend report](https://support.claude.com/en/articles/12883420-view-usage-analytics-for-team-and-enterprise-plans) in your organization's analytics settings. Cloud providers expose spend through AWS Cost Explorer, GCP Billing, or Azure Cost Management. To plan enterprise budgets across Claude chat, Claude Code, and Cowork, see the [Claude Enterprise consumption guide](https://support.claude.com/en/articles/14782391-claude-enterprise-consumption-guide).
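OpenTelemetry export works on every provider, so it can be delivered with the rest of your managed settings. A minimal sketch of an `env` fragment: the variable names aren't on this page, so treat them as assumptions and confirm them in [Monitoring usage](/docs/en/monitoring-usage). The helper and collector endpoint are hypothetical.

```python
import json


def telemetry_settings(endpoint):
    """Hypothetical helper: build an env fragment for OTLP export over gRPC."""
    # Assumption: these variable names match the Monitoring usage page.
    return {
        "env": {
            "CLAUDE_CODE_ENABLE_TELEMETRY": "1",
            "OTEL_METRICS_EXPORTER": "otlp",  # metrics
            "OTEL_LOGS_EXPORTER": "otlp",     # events
            "OTEL_EXPORTER_OTLP_PROTOCOL": "grpc",
            "OTEL_EXPORTER_OTLP_ENDPOINT": endpoint,
        }
    }


# Hypothetical collector; 4317 is the default OTLP/gRPC port.
print(json.dumps(telemetry_settings("http://collector.example.com:4317"), indent=2))
```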

## Review data handling

On Team, Enterprise, Claude API, and cloud provider plans, Anthropic doesn't train models on your code or prompts. Your API provider determines retention and compliance posture.

| Topic | What to know | Where to start |
| :- | :- | :- |
| Data usage policy | What Anthropic collects, how long it's retained, what's never used for training | [Data usage](/docs/en/data-usage) |
| Zero Data Retention (ZDR) | Prompts and model responses generated during Claude Code sessions aren't stored by Anthropic after the response is returned, except where needed to comply with law or combat misuse. Available to qualified accounts on Claude for Enterprise | [Zero data retention](/docs/en/zero-data-retention) |
| HIPAA configuration | For Claude for Enterprise organizations that have HIPAA enabled. Some Claude Code features are turned off and others are off by default | [Set up Claude Code for a HIPAA-ready organization](/docs/en/hipaa-setup) |
| Security architecture | Network model, encryption, authentication, audit trail | [Security](/docs/en/security) |

If you need request-level audit logging or need to route traffic by data sensitivity, we recommend placing a gateway between developers and your provider. A self-hosted [Claude apps gateway](/docs/en/claude-apps-gateway) records a per-request audit log with IdP identity, or you can use another [LLM gateway](/docs/en/llm-gateway).

Sessions that go through a gateway aren't eligible for the HIPAA configuration. [Check how developers sign in and connect](/docs/en/hipaa-setup#check-how-developers-sign-in-and-connect) lists which sign-in and connection methods are eligible. For regulatory requirements and certifications, see [Legal and compliance](/docs/en/legal-and-compliance).

## Verify and onboard

After configuring managed settings, have a developer run `/status` inside Claude Code in a terminal. On the **Status** tab, look for `Enterprise managed settings` in the [list of setting sources](/docs/en/managed-settings#read-the-source-in-/status).
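If you deploy a file and the source is missing from `/status`, it can help to rule out a missing or malformed file first. This hypothetical check assumes the file is plain UTF-8 JSON with an object at the top level. It says nothing about whether the keys are valid or whether Claude Code applied them, so `/status` remains the check that matters.

```python
import json
from pathlib import Path


def check_managed_file(path):
    """Hypothetical helper: return a problem description, or None if the file parses."""
    file = Path(path)
    if not file.is_file():
        return "file not found"
    try:
        # Assumption: the file is plain UTF-8 JSON.
        data = json.loads(file.read_text(encoding="utf-8"))
    except json.JSONDecodeError as error:
        return f"invalid JSON at line {error.lineno}"
    if not isinstance(data, dict):
        return "top-level value is not an object"
    return None


# Linux and WSL path; use the macOS or Windows path on those platforms.
print(check_managed_file("/etc/claude-code/managed-settings.json") or "file parses")
```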

Share these resources to help developers get started:

* [Quickstart](/docs/en/quickstart): first-session walkthrough from install to working with a project
* [Common workflows](/docs/en/common-workflows): patterns for everyday tasks like code review, refactoring, and debugging
* [Claude Code 101](https://academy.claude.com/courses/claude-code-101) and [Claude Code in Action](https://academy.claude.com/courses/claude-code-in-action): free self-paced courses on [Claude Academy](https://academy.claude.com/)

For login issues, point developers to [authentication troubleshooting](/docs/en/troubleshoot-install#login-and-authentication). The most common fixes are:

* Run `/logout` then `/login` to switch accounts
* Run `claude update` if the enterprise auth option is missing
* Restart the terminal after updating

If a developer sees "You haven't been added to your organization yet," confirm that you added them the way your [provisioning mode](https://support.claude.com/en/articles/13133195-set-up-jit-or-scim-provisioning) requires and that a seat is available.

## Next steps

With provider and delivery mechanism chosen, move on to detailed configuration:

* [Server-managed settings](/docs/en/server-managed-settings): deliver managed policy from the Claude admin console
* [All settings](/docs/en/settings-reference): every setting key, with where it goes and an example
* [Which value Claude Code uses](/docs/en/settings#which-value-claude-code-uses): the precedence rules across managed, project, local, and user settings
* [Manage plugins for your organization](/docs/en/plugins/org): install shared plugins on every machine through managed settings
* [Monorepos and large repos](/docs/en/large-codebases): per-directory configuration patterns for organizations deploying into a monorepo
* [Amazon Bedrock](/docs/en/amazon-bedrock), [Google Cloud's Agent Platform](/docs/en/google-vertex-ai), [Microsoft Foundry](/docs/en/microsoft-foundry): provider-specific deployment
* [Claude Enterprise Administrator Guide](https://claude.com/resources/tutorials/claude-enterprise-administrator-guide): SSO, SCIM, seat management, and rollout playbook