# Claude Code on Amazon Bedrock
Source: https://code.claude.com/docs/en/amazon-bedrock

Configure Claude Code to run through Amazon Bedrock, including setup, IAM configuration, and troubleshooting.

This page covers setting up Amazon Bedrock for the Claude Code CLI and IDE extensions.

> [!NOTE]
>
> To use Amazon Bedrock in the **Code** tab of the Claude Desktop app, you or your administrator configures the app:
>
> * **Your organization installed the app**: ask your administrator to [configure it for Amazon Bedrock](https://claude.com/docs/third-party/claude-desktop/bedrock)
> * **You install the app yourself**: follow the [single-machine setup steps](https://claude.com/docs/third-party/claude-desktop/installation#single-machine-setup) and enter the [connection and model values for Amazon Bedrock](https://claude.com/docs/third-party/claude-desktop/bedrock#configure-the-app)

## Prerequisites

Before configuring Claude Code with Amazon Bedrock, ensure you have:

* An AWS account with Amazon Bedrock access enabled
* Access to the Claude models you want to use (for example, Claude Sonnet 4.6) in Amazon Bedrock
* The AWS CLI installed and configured (optional; needed only if you have no other way to get credentials)
* The IAM permissions described in [IAM configuration](#iam-configuration)

To sign in with your own Amazon Bedrock credentials, follow [Sign in with Bedrock](#sign-in-with-bedrock) below. To deploy Claude Code across a team, use the [manual setup](#set-up-manually) steps and [pin your model versions](#4-pin-model-versions) before rolling out.

## Sign in with Bedrock

If you already have AWS credentials, the login wizard walks you through connecting Claude Code to Amazon Bedrock. You complete the AWS-side prerequisites once per account; the wizard handles the Claude Code side.

**1. Enable Anthropic models in your AWS account**

In the [Amazon Bedrock console](https://console.aws.amazon.com/bedrock/), open the Model catalog, select an Anthropic model, and submit the use case form. Access is granted immediately after submission. See [Submit use case details](#1-submit-use-case-details) for AWS Organizations and [IAM configuration](#iam-configuration) for the permissions your role needs.

**2. Start Claude Code and choose Amazon Bedrock**

Run `claude`. At the login prompt, select **3rd-party platform**, then **Amazon Bedrock**. If you're already signed in and see the chat prompt instead, run `/setup-bedrock` to open the wizard. Until `CLAUDE_CODE_USE_BEDROCK=1` is set, Claude Code [hides the command from the command menu](/docs/en/commands#how-the-command-menu-matches-what-you-type); type it in full.

**3. Follow the wizard prompts**

Choose how you authenticate to AWS: an AWS profile detected from your `~/.aws` directory, an Amazon Bedrock API key, an access key and secret, or credentials already in your environment. The wizard asks for your region, verifies which Claude models your account can invoke, and lets you pin them. It saves the result to the `env` block of your [user settings file](/docs/en/settings), so you don't need to export environment variables yourself.

After you've signed in, run `/setup-bedrock` any time to reopen the wizard and change your credentials, region, or model pins. The model pin step starts from your currently pinned models. The wizard writes to `~/.claude/settings.json`, or to `$CLAUDE_CONFIG_DIR/settings.json` when [`CLAUDE_CONFIG_DIR`](/docs/en/env-vars#variables) is set.
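
To check what the wizard saved, you need the path of the file it wrote. This minimal sketch applies the rule above; the `claude_settings_path` helper is a hypothetical name, not a Claude Code command:

```bash
# Hypothetical helper: print the settings file the wizard writes to.
# Uses $CLAUDE_CONFIG_DIR when it is set, and ~/.claude otherwise.
claude_settings_path() {
  echo "${CLAUDE_CONFIG_DIR:-$HOME/.claude}/settings.json"
}

claude_settings_path
```

Run `cat "$(claude_settings_path)"` and look at the `env` block to see the saved values.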

## Set up manually

To configure Amazon Bedrock through environment variables instead of the wizard, for example in CI or a scripted enterprise rollout, follow the steps below.

### 1. Submit use case details

Before you invoke an Anthropic model for the first time, submit use case details. You do this once per AWS account.

1. Confirm that you have the permissions described in [IAM configuration](#iam-configuration).
2. Go to the [Amazon Bedrock console](https://console.aws.amazon.com/bedrock/).
3. Select an Anthropic model from the **Model catalog**.
4. Complete the use case form. Access is granted immediately after submission.

If you use AWS Organizations, you can submit the form once from the management account using the [`PutUseCaseForModelAccess` API](https://docs.aws.amazon.com/bedrock/latest/APIReference/API_PutUseCaseForModelAccess.html). This call requires the `bedrock:PutUseCaseForModelAccess` IAM permission. Approval extends to child accounts automatically.

### 2. Configure AWS credentials

Claude Code uses the default AWS SDK credential chain. If the machine already supplies credentials to that chain, such as an Amazon EC2 instance profile or Amazon ECS task credentials, skip to [step 3](#3-configure-claude-code).

Otherwise, set up your credentials with one of the methods below. The first two can use an IAM user's access keys, which AWS [warns against](https://docs.aws.amazon.com/cli/latest/userguide/cli-authentication-user.html) when you develop purpose-built software or work with real data.

* [`aws configure`](#use-aws-configure): save an IAM user's access key to a profile in your `~/.aws` directory
* [Access key environment variables](#export-an-access-key): set an access key, or temporary credentials with a session token, in the current shell only
* [SSO profile](#use-an-sso-profile): sign in through IAM Identity Center in your browser and get temporary credentials. Use this method if you access your AWS account through IAM Identity Center.
* [AWS Management Console credentials](#use-aws-management-console-credentials): sign in through your browser with your AWS Management Console credentials and get temporary credentials. AWS [recommends this method](https://docs.aws.amazon.com/signin/latest/userguide/command-line-sign-in.html) if you access your AWS account as the root user, as an IAM user, or through federation with IAM.
* [Amazon Bedrock API key](#use-an-amazon-bedrock-api-key): authenticate with a bearer token that works only for Amazon Bedrock, instead of AWS credentials

#### Use `aws configure`

Run `aws configure` and enter your access key ID, secret access key, and default region when prompted:

```bash theme={null}
aws configure
```

The AWS CLI saves the key to the `default` profile in `~/.aws/credentials`, where the credential chain reads it.

#### Export an access key

Export your access key as environment variables. `AWS_SESSION_TOKEN` is required only with temporary credentials, so leave that line out if your access key belongs to an IAM user:

> [tab] Bash or Zsh
>
> ```bash theme={null}
> export AWS_ACCESS_KEY_ID=your-access-key-id
> export AWS_SECRET_ACCESS_KEY=your-secret-access-key
> export AWS_SESSION_TOKEN=your-session-token
> ```

> [tab] PowerShell
>
> ```powershell theme={null}
> $env:AWS_ACCESS_KEY_ID = "your-access-key-id"
> $env:AWS_SECRET_ACCESS_KEY = "your-secret-access-key"
> $env:AWS_SESSION_TOKEN = "your-session-token"
> ```
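
If you switch from temporary credentials to an IAM user's key in the same shell, the old session token stays exported and no longer matches the key. This sketch avoids that by clearing the token whenever you don't pass one. The `set_aws_keys` helper is a hypothetical name, and the values are placeholders:

```bash
# Hypothetical helper: export an access key and an optional session token.
set_aws_keys() {
  export AWS_ACCESS_KEY_ID="$1"
  export AWS_SECRET_ACCESS_KEY="$2"
  if [ -n "${3:-}" ]; then
    # Temporary credentials include a session token.
    export AWS_SESSION_TOKEN="$3"
  else
    # IAM user keys have no token, so remove any leftover value.
    unset AWS_SESSION_TOKEN
  fi
}

set_aws_keys your-access-key-id your-secret-access-key
```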

#### Use an SSO profile

If you don't have an AWS SSO profile, create one with `aws configure sso`. The command prompts for your SSO start URL and SSO region. Get them from your AWS administrator, or [under **Access keys** in your AWS access portal](https://docs.aws.amazon.com/cli/latest/userguide/cli-configure-sso.html).

To use your SSO profile with Claude Code, sign in and set `AWS_PROFILE`. Replace `your-profile-name` with your profile's name before running these commands.

> [tab] Bash or Zsh
>
> ```bash theme={null}
> aws sso login --profile=your-profile-name
>
> export AWS_PROFILE=your-profile-name
> ```

> [tab] PowerShell
>
> ```powershell theme={null}
> aws sso login --profile=your-profile-name
>
> $env:AWS_PROFILE = "your-profile-name"
> ```

Claude Code requests role credentials from the IAM Identity Center region named by the profile's `sso_region`, which doesn't need to match the region you run Amazon Bedrock in.
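
To show the two regions side by side, this sketch prints an example `~/.aws/config` profile. The `print_sso_profile` helper, start URL, account ID, role name, and both regions are hypothetical; `aws configure sso` may instead place the SSO values in a separate `sso-session` section:

```bash
# Hypothetical helper: print an example SSO profile with placeholder values.
# sso_region is where IAM Identity Center runs; region is where you call Bedrock.
print_sso_profile() {
  cat <<'EOF'
[profile your-profile-name]
sso_start_url = https://example.awsapps.com/start
sso_region = us-east-1
sso_account_id = 123456789012
sso_role_name = BedrockUser
region = eu-west-1
EOF
}

print_sso_profile
```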

#### Use AWS Management Console credentials

The `aws login` command requires AWS CLI 2.32.0 or later. For the IAM policy your identity needs, see the [AWS instructions for `aws login`](https://docs.aws.amazon.com/signin/latest/userguide/command-line-sign-in.html).

Run the command to sign in through your browser with your AWS Management Console credentials:

```bash theme={null}
aws login
```

The session is valid for up to 12 hours, after which you run `aws login` again.
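
In a setup script, you may want to confirm the CLI version before calling `aws login`. This sketch assumes `aws --version` output starts with `aws-cli/<major>.<minor>.<patch>`; the `aws_supports_login` helper is a hypothetical name:

```bash
# Hypothetical helper: succeed when the installed AWS CLI is 2.32.0 or later.
# Assumes the first line of output looks like "aws-cli/2.32.0 Python/...".
aws_supports_login() {
  aws --version 2>&1 | awk -F'[/. ]' '
    NR == 1 && $1 == "aws-cli" {
      major = $2 + 0
      minor = $3 + 0
      ok = (major > 2 || (major == 2 && minor >= 32))
    }
    END { exit !ok }'
}
```

Use it as a guard: `aws_supports_login && aws login`. The check also fails when the AWS CLI isn't installed.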

#### Use an Amazon Bedrock API key

An Amazon Bedrock API key is a bearer token that authenticates your requests in place of AWS credentials. AWS issues [two types of key](https://docs.aws.amazon.com/bedrock/latest/userguide/api-keys.html):

* **Short-term keys**: last up to 12 hours. AWS recommends them over long-term keys for production environments.
* **Long-term keys**: last until an expiration date you set. AWS recommends them only for exploration.

Export the key as `AWS_BEARER_TOKEN_BEDROCK`:

> [tab] Bash or Zsh
>
> ```bash theme={null}
> export AWS_BEARER_TOKEN_BEDROCK=your-bedrock-api-key
> ```

> [tab] PowerShell
>
> ```powershell theme={null}
> $env:AWS_BEARER_TOKEN_BEDROCK = "your-bedrock-api-key"
> ```

When `AWS_BEARER_TOKEN_BEDROCK` is set, Claude Code authenticates with the key. [Learn more about Amazon Bedrock API keys](https://aws.amazon.com/blogs/machine-learning/accelerate-ai-development-with-amazon-bedrock-api-keys/).
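
Typing the key on the command line can leave it in your shell history. One way to avoid that is to read it from a file, as in this sketch; the `load_bedrock_key` helper and the key file are assumptions, not part of Claude Code:

```bash
# Hypothetical helper: export the API key stored in the file passed as $1.
load_bedrock_key() {
  if [ ! -r "$1" ]; then
    echo "cannot read $1" >&2
    return 1
  fi
  # Command substitution drops the trailing newline.
  AWS_BEARER_TOKEN_BEDROCK=$(cat "$1")
  export AWS_BEARER_TOKEN_BEDROCK
}
```

For example, run `load_bedrock_key "$HOME/.bedrock-api-key"` after restricting that hypothetical file with `chmod 600`.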

#### Credential caching and resolution timeout

Claude Code resolves the AWS default credential provider chain once and keeps the resolved credentials in memory. It reuses them until five minutes before they expire, or for one hour when they carry no expiration, so an SSO-backed profile requests credentials from IAM Identity Center about once per credential lifetime. A credential error from the API clears the cache, and the retry resolves fresh credentials.

The cache covers every credential method listed at the start of this step except an Amazon Bedrock API key, which doesn't use the provider chain. To resolve the chain on every request instead, set [`CLAUDE_CODE_SKIP_AWS_CRED_CACHE=1`](/docs/en/env-vars).
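
The cache lifetime rule can be sketched as arithmetic on Unix timestamps. This is an illustration of the documented rule, not Claude Code's implementation; the `cache_expiry` helper and sample times are hypothetical:

```bash
# Hypothetical helper: print when cached credentials stop being reused.
# $1 is the resolve time and $2 is the optional expiration, both in seconds.
cache_expiry() {
  if [ -n "${2:-}" ]; then
    # Reuse until five minutes (300 s) before the credentials expire.
    echo $(($2 - 300))
  else
    # Without an expiration, reuse for one hour (3600 s).
    echo $(($1 + 3600))
  fi
}

cache_expiry 0 28800  # 8-hour credentials: prints 28500
cache_expiry 0        # no expiration: prints 3600
```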

The credential resolution that fills the cache times out after 60 seconds. If a step in the chain stalls, for example a `credential_process` helper that waits for input it can't receive, the request fails with [`AWS default-chain credential resolve timed out`](/docs/en/errors#aws-default-chain-credential-resolve-timed-out). If your chain runs an interactive sign-in that legitimately takes longer, such as browser-based SSO with MFA through a wrapper like `aws-vault`, raise the limit by setting [`CLAUDE_CODE_AWS_CHAIN_RESOLVE_TIMEOUT_MS`](/docs/en/env-vars) to a value in milliseconds. With `CLAUDE_CODE_SKIP_AWS_CRED_CACHE=1` set, each API request resolves the chain without this limit.

Unless you authenticate with an Amazon Bedrock API key, the [setup wizard](#sign-in-with-bedrock) applies the same limit to each AWS call it makes while verifying your credentials and to the credential lookup before each model check. During credential verification, a check that exceeds the limit fails with [`Timed out after 60s waiting for AWS`](/docs/en/errors#bedrock-setup-verification-timed-out-waiting-for-aws).
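
As a minimal sketch, this raises the limit for a slow browser sign-in. The three-minute value is an assumption; choose one that fits your sign-in flow:

```bash
# Assumed budget for a browser-based SSO sign-in with MFA.
timeout_seconds=180

# The variable takes milliseconds, so this sets 180000.
export CLAUDE_CODE_AWS_CHAIN_RESOLVE_TIMEOUT_MS=$((timeout_seconds * 1000))
```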

#### Advanced credential configuration

Claude Code supports automatic credential refresh for AWS SSO and corporate identity providers through two settings, `awsAuthRefresh` and `awsCredentialExport`. Add them to your Claude Code settings file (see [Settings](/docs/en/settings) for file locations).

The two settings run under different conditions:

* **`awsAuthRefresh`**: runs only when Claude Code detects that your AWS credentials are expired, either locally based on their timestamp or when the API returns a credential error, then retries the request with refreshed credentials.
* **`awsCredentialExport`**: runs at session start and on each credential reload, even when the credentials in your AWS default credential provider chain are still valid. Use this when your Amazon Bedrock account requires cross-account credentials that differ from the ones the default provider chain would resolve.

Before running the `awsAuthRefresh` command, Claude Code makes an STS `GetCallerIdentity` call to confirm that your credentials are actually expired, and skips the command when they still work. Claude Code sends this check through your [proxy configuration](/docs/en/network-config#proxy-configuration), honoring `HTTPS_PROXY` and `NO_PROXY`.
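
You can approximate this check-then-refresh flow with the AWS CLI, for example to debug a profile outside Claude Code. This sketch is not Claude Code's implementation: the `refresh_if_expired` helper is hypothetical, and it assumes any failed STS call means the credentials expired:

```bash
# Hypothetical helper: sign in again only when the profile in $1 stops working.
refresh_if_expired() {
  if aws sts get-caller-identity --profile "$1" >/dev/null 2>&1; then
    echo "credentials still valid, skipping refresh"
  else
    # Assumption: any STS failure, including a network error, counts as expiry.
    aws sso login --profile "$1"
  fi
}
```

Run it as `refresh_if_expired myprofile`.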

##### Refresh credentials with `awsAuthRefresh`

Use the `awsAuthRefresh` setting for a command that modifies the `.aws` directory, such as a browser-based SSO sign-in. In an interactive session, you see the command's output, such as a URL or code. You can't type input to the command.

This example runs `aws sso login` for the `myprofile` profile:

```json theme={null}
{
  "awsAuthRefresh": "aws sso login --profile myprofile",
  "env": {
    "AWS_PROFILE": "myprofile"
  }
}
```

##### Export credentials with `awsCredentialExport`

Use the `awsCredentialExport` setting for a command that prints credentials. Claude Code runs the command without a terminal (TTY) on standard input, output, or error, and captures its output without showing it.

The command must output JSON in this format:

```json theme={null}
{
  "Credentials": {
    "AccessKeyId": "value",
    "SecretAccessKey": "value",
    "SessionToken": "value",
    "Expiration": "2026-01-01T00:00:00Z"
  }
}
```

The flat output from `aws configure export-credentials --format process` is also accepted, with the same keys at the top level instead of nested under `Credentials`.

`Expiration` is optional. When the command returns a valid ISO 8601 `Expiration`, Claude Code caches the credentials until five minutes before that time. Without it, credentials are cached for one hour.
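
For cross-account access, one option is a small script that assumes a role, because `aws sts assume-role` returns a `Credentials` object with these same four keys. This sketch writes such a script; the `write_export_script` helper, role ARN, and session name are hypothetical:

```bash
# Hypothetical helper: write a credential export script to the path in $1.
write_export_script() {
  cat > "$1" <<'EOF'
#!/bin/sh
# Placeholder role ARN and session name: replace them with your own.
# --query keeps only the Credentials object from the response.
exec aws sts assume-role \
  --role-arn arn:aws:iam::123456789012:role/BedrockAccess \
  --role-session-name claude-code \
  --query '{Credentials: Credentials}' \
  --output json
EOF
  chmod +x "$1"
}
```

After you run `write_export_script` with a path of your choice, set `awsCredentialExport` to that path. The script never prompts, which suits a command that runs without a terminal.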

### 3. Configure Claude Code

Set the following environment variables to enable Amazon Bedrock:

> [tab] Bash or Zsh
>
> ```bash theme={null}
> # Enable Bedrock integration
> export CLAUDE_CODE_USE_BEDROCK=1
> export AWS_REGION=us-east-1  # optional if your AWS profile already sets a region
>
> # Optional: Override the AWS region for the small/fast model (Bedrock and Mantle).
> # On Bedrock, has no effect without ANTHROPIC_DEFAULT_HAIKU_MODEL
> # or the deprecated ANTHROPIC_SMALL_FAST_MODEL set.
> export ANTHROPIC_SMALL_FAST_MODEL_AWS_REGION=us-west-2
>
> # Optional: Override the Bedrock endpoint URL for custom endpoints or gateways
> # export ANTHROPIC_BEDROCK_BASE_URL=https://bedrock-runtime.us-east-1.amazonaws.com
> ```

> [tab] PowerShell
>
> ```powershell theme={null}
> # Enable Bedrock integration
> $env:CLAUDE_CODE_USE_BEDROCK = "1"
> $env:AWS_REGION = "us-east-1"  # optional if your AWS profile already sets a region
>
> # Optional: Override the AWS region for the small/fast model (Bedrock and Mantle).
> # On Bedrock, has no effect without ANTHROPIC_DEFAULT_HAIKU_MODEL
> # or the deprecated ANTHROPIC_SMALL_FAST_MODEL set.
> $env:ANTHROPIC_SMALL_FAST_MODEL_AWS_REGION = "us-west-2"
>
> # Optional: Override the Bedrock endpoint URL for custom endpoints or gateways
> # $env:ANTHROPIC_BEDROCK_BASE_URL = "https://bedrock-runtime.us-east-1.amazonaws.com"
> ```

When enabling Amazon Bedrock for Claude Code, keep the following in mind:

* You only need to set `AWS_REGION` to override your AWS profile's region or when your profile has no region. Claude Code resolves the region in this order:

  * `AWS_REGION`
  * `AWS_DEFAULT_REGION`
  * the `region` set on your active AWS profile, read from the AWS shared credentials file first and then the shared config file, matching AWS SDK precedence
  * `us-east-1`

  If a value from any of these sources isn't shaped like a region name, Claude Code treats it as unset and continues down the order. For example, Claude Code treats a value containing a slash, dot, or space as unset.

  The active profile is `AWS_PROFILE` if set, otherwise `default`. Set `AWS_SHARED_CREDENTIALS_FILE` or `AWS_CONFIG_FILE` to point at non-default file paths.

  Run `/status` to see the resolved region. When the region came from your AWS config files or the default fallback, Claude Code also notes the source in the `/status` output.
* The `/logout` command is unavailable on Amazon Bedrock because AWS credentials handle authentication.
* The WebSearch tool is not available on Amazon Bedrock. See [WebSearch tool behavior](/docs/en/tools-reference#websearch-tool-behavior).
* To keep environment variables such as `AWS_PROFILE` from leaking to other processes, set them in a settings file instead of your shell. See [Settings](/docs/en/settings).
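
The region resolution order can be sketched as a short function. This is an illustration, not Claude Code's implementation: `resolve_region` is a hypothetical name, it takes the profile's region as an argument instead of reading your AWS files, and it rejects only the characters named above:

```bash
# Hypothetical helper: $1 is the region from your active AWS profile, if any.
resolve_region() {
  for candidate in "${AWS_REGION:-}" "${AWS_DEFAULT_REGION:-}" "${1:-}"; do
    case "$candidate" in
      # Assumption: only empty values and values with a slash, dot, or space
      # are skipped. The real check may reject more.
      '' | */* | *.* | *' '*) continue ;;
    esac
    echo "$candidate"
    return
  done
  # Nothing usable was found, so use the default.
  echo us-east-1
}
```

For example, with `AWS_REGION` set to a URL and `AWS_DEFAULT_REGION` unset, `resolve_region eu-west-1` prints `eu-west-1`.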

### 4. Pin model versions

> [!WARNING]
>
> Pin specific model versions when deploying to multiple users. Without pinning, model aliases such as `sonnet` and `opus` resolve to Claude Code's built-in default for Amazon Bedrock, which can lag the newest release and may not yet be available in your account. Claude Code [falls back](#startup-model-checks) to an earlier or lower-tier model at startup when the default is unavailable, but pinning lets you control when your users move to a new model.
>
> Claude Opus 5.6 has data retention requirements. Before you deploy, read [Data retention on Amazon Bedrock](#data-retention-on-amazon-bedrock).

To pin a model version, set the `ANTHROPIC_DEFAULT_*_MODEL` environment variables to specific Amazon Bedrock model IDs.

For each alias's default version on Amazon Bedrock, see [Model aliases](/docs/en/model-config#model-aliases). To use Haiku 5.5 on the Invoke API with v2.1.293 or later, pass its [Anthropic model ID](#map-each-model-version-to-an-inference-profile): `claude --model claude-haiku-5-5`.

This example pins each alias to a specific version:

> [tab] Bash or Zsh
>
> ```bash theme={null}
> export ANTHROPIC_DEFAULT_OPUS_MODEL='us.anthropic.claude-opus-4-8'
> export ANTHROPIC_DEFAULT_SONNET_MODEL='us.anthropic.claude-sonnet-4-6'
> export ANTHROPIC_DEFAULT_HAIKU_MODEL='us.anthropic.claude-haiku-4-5-20251001-v1:0'
> ```

> [tab] PowerShell
>
> ```powershell theme={null}
> $env:ANTHROPIC_DEFAULT_OPUS_MODEL = "us.anthropic.claude-opus-4-8"
> $env:ANTHROPIC_DEFAULT_SONNET_MODEL = "us.anthropic.claude-sonnet-4-6"
> $env:ANTHROPIC_DEFAULT_HAIKU_MODEL = "us.anthropic.claude-haiku-4-5-20251001-v1:0"
> ```

These IDs use the `us.` cross-region inference profile prefix. If you use a different region prefix, replace `us.` with it; if you use application inference profiles, set the variables to their ARNs. In AWS GovCloud regions, use the `us-gov.` prefix.

To keep the built-in default models and change only their preferred prefix, set [`ANTHROPIC_BEDROCK_REGION_PREFIX`](#cross-region-inference-profile-prefixes) instead of pinning. The difference shows in what the `opus` alias resolves to:

| You set | The `opus` alias resolves to |
| :- | :- |
| `ANTHROPIC_DEFAULT_OPUS_MODEL='us.anthropic.claude-opus-4-8'` | `us.anthropic.claude-opus-4-8`, the exact ID you pinned |
| `ANTHROPIC_BEDROCK_REGION_PREFIX=global` | `global.anthropic.claude-opus-5-6`, the built-in default with your preferred prefix |

For current and legacy model IDs, see [Models overview](https://platform.claude.com/docs/en/about-claude/models/overview). For the full list of pinning environment variables, see [Model configuration](/docs/en/model-config#pin-models-for-third-party-deployments).
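
Before you pin, it can help to see which profile IDs your account lists. This sketch uses the AWS CLI and assumes your identity has the `bedrock:ListInferenceProfiles` permission; the `list_claude_profiles` helper is a hypothetical name:

```bash
# Hypothetical helper: list Anthropic inference profile IDs.
# $1 is the AWS region and $2 is the prefix, such as "us." or "global."
list_claude_profiles() {
  aws bedrock list-inference-profiles \
    --region "$1" \
    --query "inferenceProfileSummaries[?starts_with(inferenceProfileId, '${2}anthropic.')].inferenceProfileId" \
    --output text
}
```

Run it as `list_claude_profiles us-east-1 us.`. A listed profile doesn't by itself prove that your role can invoke the model.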

After you pin, you can also [hide older versions from the `/model` picker](/docs/en/model-config#model-picker-with-a-pinned-model).

Claude Code uses these default models when no pinning variables are set:

| Model type | Default model |
| :- | :- |
| Primary model | Opus 5.6, for example `us.anthropic.claude-opus-5-6` in a `us-*` region on the Invoke API |
| Small/fast model | Sonnet 5.6 on the Invoke API, for example `us.anthropic.claude-sonnet-5-6` in a `us-*` region |

On the Invoke API, your region can keep you on an older model version. See [When a default model would run outside your region](#when-a-default-model-would-run-outside-your-region).

Background tasks such as session title generation use the small/fast model, normally a Haiku-class model. On the Invoke API, Claude Code uses the default Sonnet model for background tasks because Haiku may not be enabled in every account or region. In a session that uses only [Mantle](#use-the-mantle-endpoint), background tasks use the primary model. Two choices change which model runs background tasks:

* When you select a primary model with `--model`, `ANTHROPIC_MODEL`, or the `model` setting, background tasks use that model. When Claude Code starts the session on the model you set with [`ANTHROPIC_DEFAULT_MODEL`](/docs/en/model-config#set-a-default-model-for-new-sessions), background tasks use that model too. Setting `ANTHROPIC_DEFAULT_OPUS_MODEL` without `ANTHROPIC_DEFAULT_SONNET_MODEL` also counts as a selection, because the built-in Sonnet model may not be enabled in an account that pins its own Opus model.
* To use Haiku for background tasks, set `ANTHROPIC_DEFAULT_HAIKU_MODEL` to a model ID that is available in your account.

> [!WARNING]
>
> Opus models have a higher per-token price than Sonnet models, so if you don't pin a primary model, you're billed at the Opus rate. To use Sonnet as the primary model, do either of these:
>
> * Set `ANTHROPIC_MODEL` to a full Sonnet model ID.
> * On the Invoke API, set `ANTHROPIC_DEFAULT_SONNET_MODEL` and leave `ANTHROPIC_DEFAULT_OPUS_MODEL` unset. This works only while [allowlist enforcement for the Default model](/docs/en/model-config#enforce-the-allowlist-for-the-default-model) is off.
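
As a minimal sketch of the second option, assuming the Invoke API, a `us.` prefix, and allowlist enforcement turned off:

```bash
# Pin Sonnet. Assumes your account can invoke this ID under the us. prefix.
export ANTHROPIC_DEFAULT_SONNET_MODEL='us.anthropic.claude-sonnet-4-6'

# This option works only while the Opus variable is unset.
unset ANTHROPIC_DEFAULT_OPUS_MODEL
```

`unset` clears only the shell variable, so also remove any Opus pin from the `env` block of your settings files.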

To customize models further, use one of these methods:

> [tab] Bash or Zsh
>
> ```bash theme={null}
> # Using inference profile ID
> export ANTHROPIC_MODEL='us.anthropic.claude-sonnet-4-6'
> export ANTHROPIC_DEFAULT_HAIKU_MODEL='us.anthropic.claude-haiku-4-5-20251001-v1:0'
>
> # Or using application inference profile ARN (replaces the ANTHROPIC_MODEL value above, so set only one)
> export ANTHROPIC_MODEL='arn:aws:bedrock:us-east-2:your-account-id:application-inference-profile/your-model-id'
>
> # Optional: Disable prompt caching if needed
> # export DISABLE_PROMPT_CACHING=1
>
> # Optional: Request 1-hour prompt cache TTL instead of the 5-minute default
> # export ENABLE_PROMPT_CACHING_1H=1
> ```

> [tab] PowerShell
>
> ```powershell theme={null}
> # Using inference profile ID
> $env:ANTHROPIC_MODEL = "us.anthropic.claude-sonnet-4-6"
> $env:ANTHROPIC_DEFAULT_HAIKU_MODEL = "us.anthropic.claude-haiku-4-5-20251001-v1:0"
>
> # Or using application inference profile ARN (replaces the ANTHROPIC_MODEL value above, so set only one)
> $env:ANTHROPIC_MODEL = "arn:aws:bedrock:us-east-2:your-account-id:application-inference-profile/your-model-id"
>
> # Optional: Disable prompt caching if needed
> # $env:DISABLE_PROMPT_CACHING = "1"
>
> # Optional: Request 1-hour prompt cache TTL instead of the 5-minute default
> # $env:ENABLE_PROMPT_CACHING_1H = "1"
> ```

The 1-hour cache TTL is billed at a higher rate than the 5-minute default. See [cache lifetime](/docs/en/prompt-caching#cache-lifetime). To set different TTLs for your main conversation and for the requests Claude Code makes outside it, [choose the TTL yourself](/docs/en/prompt-caching#choose-the-ttl-yourself).

> [!NOTE]
>
> Prompt caching may not be available in all Amazon Bedrock regions. If cache token counts stay at zero, check [supported models, regions, and limits](https://docs.aws.amazon.com/bedrock/latest/userguide/prompt-caching.html#prompt-caching-models) in the Amazon Bedrock documentation.

#### Data retention on Amazon Bedrock

Claude Opus 5.6, the [default Opus model](/docs/en/model-config#model-aliases) where your AWS region offers it, is a [Covered Model](https://platform.claude.com/docs/en/manage-claude/api-and-data-retention#model-specific-data-retention-requirements). Unless Anthropic or AWS has confirmed that your account can use it with zero data retention, it runs only in a [data retention mode](https://docs.aws.amazon.com/bedrock/latest/userguide/data-retention.html) that retains prompts and responses:

* If your account already has data retention turned on, for example to use Claude Fable, your prompts and responses are retained once Claude Code starts using this model.
* If data retention is turned off and your account isn't confirmed for zero data retention, Amazon Bedrock rejects requests to this model.

To use the model with data retention, [turn on the `aws_review` mode](https://docs.aws.amazon.com/bedrock/latest/userguide/data-retention.html) in each AWS Region you use. In this mode, AWS can review your prompts and responses. For AWS GovCloud (US), see [who can use the model there](https://platform.claude.com/docs/en/build-with-claude/claude-on-amazon-bedrock-legacy#data-retention) instead.

If you need zero data retention, do both of these:

* **Get a confirmation**: stay on Claude Opus 5.5 until your AWS or Anthropic account team confirms that your account can use Opus 5.6 with zero data retention. Also ask them to confirm that zero data retention is in effect in your account for Opus 5.5 and any other model your sessions use.
* **Pin Opus 5.5 for your users**: set the `ANTHROPIC_DEFAULT_OPUS_MODEL` variable in [managed settings](/docs/en/managed-settings) to an ID such as `us.anthropic.claude-opus-5-5`. On [Mantle](#select-a-mantle-model), omit the `us.` prefix.
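
This sketch prints the `env` block for the pin, so a rollout script can produce either form. The `opus_pin_settings` helper is a hypothetical name, and you would merge its output into your existing managed settings:

```bash
# Hypothetical helper: print a settings fragment that pins Opus 5.5.
# $1 is the optional prefix, such as "us."; omit it for Mantle.
opus_pin_settings() {
  cat <<EOF
{
  "env": {
    "ANTHROPIC_DEFAULT_OPUS_MODEL": "${1:-}anthropic.claude-opus-5-5"
  }
}
EOF
}

opus_pin_settings us.  # Invoke API, us. prefix
opus_pin_settings      # Mantle, no prefix
```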

#### Map each model version to an inference profile

The `ANTHROPIC_DEFAULT_*_MODEL` environment variables configure one inference profile per model family. If your organization needs to expose several versions of the same family in the `/model` picker, each routed to its own application inference profile ARN, use the `modelOverrides` setting in your [settings file](/docs/en/settings#where-settings-live) instead.

This example maps two Opus versions to distinct ARNs:

```json theme={null}
{
  "modelOverrides": {
    "claude-opus-4-7": "arn:aws:bedrock:us-east-2:123456789012:application-inference-profile/opus-47-prod",
    "claude-opus-4-6": "arn:aws:bedrock:us-east-2:123456789012:application-inference-profile/opus-46-prod"
  }
}
```

When a user selects one of these versions in `/model`, Claude Code calls Amazon Bedrock with the mapped ARN. See [Override model IDs per version](/docs/en/model-config#override-model-ids-per-version) for details on how overrides interact with `availableModels` and other model settings.

## Startup model checks

At startup, Claude Code checks that your account can use the models it plans to run. The result depends on whether you [pinned a model version](#4-pin-model-versions):

* **You pinned an older model version**: if your account can invoke the newer version under the same [prefix](#cross-region-inference-profile-prefixes) as your pin, such as `eu.`, Claude Code prompts you to update the pin. If you accept, Claude Code writes the new model ID to your [user settings file](/docs/en/settings) and restarts.
* **You didn't pin, and the default model isn't available**: Claude Code shows a notice and uses an earlier model version for that session, or a Sonnet model if no Opus version is available. To stop the notice, enable the model that it names or pin a version of that model.
* **You didn't pin, and you have no quota for the default model**: requests can fail until you raise the quota or [pin a model version](#4-pin-model-versions).

Claude Code doesn't check or prompt for these pins:

* A pin in the `env` block of [managed settings](/docs/en/managed-settings)
* On v2.1.354 or later, a pin in the `env` block of project settings, local settings, or settings that you pass with `--settings`
* A pin that points to an [application inference profile ARN](#map-each-model-version-to-an-inference-profile), because your administrator manages it

### When a default model would run outside your region

On the Invoke API, Claude Code can keep an older model version under a regional [prefix](#cross-region-inference-profile-prefixes):

* **With an EU or Asia Pacific prefix**: Opus 5.5 and Sonnet 4.5 each stay the default until your account lists the 5.6 version under a regional prefix.
* **If you see `<model> would run outside your AWS region`**: the session uses an older version.

Requests can still go to a `global.` inference profile, for example when:

* You or your settings select a later model version by its Anthropic model ID
* Your account lists Opus 5.5 and 5.6, or Sonnet 4.5 and 5.6, only under `global.`
* The [startup checks](#startup-model-checks) time out and your prefix isn't an EU or Asia Pacific one

To control the prefix in terminal sessions, [pin a model ID](#4-pin-model-versions).
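
As a minimal sketch for an EU deployment, this pins both aliases under one prefix. It assumes your account lists these two model versions under `eu.`, which you should confirm first:

```bash
# Assumption: both profiles below exist under this prefix in your account.
prefix='eu.'

export ANTHROPIC_DEFAULT_OPUS_MODEL="${prefix}anthropic.claude-opus-5-5"
export ANTHROPIC_DEFAULT_SONNET_MODEL="${prefix}anthropic.claude-sonnet-4-5-20250929-v1:0"
```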

### Start a session on a specific model

If you [start a session](/docs/en/model-config#setting-your-model) on a specific Sonnet or Opus version, such as with `--model`, Claude Code pins the matching alias to that version for the session. It also skips the startup check for the default that your model replaces. An alias that you already pinned keeps its version.

These don't act as pins when you start a session on them:

* A model alias such as `opus`
* A model ID Claude Code doesn't recognize, such as an application inference profile ARN

### Remembered model refusals

When the startup model checks find a model your account can't invoke, Claude Code can remember the refusal on this machine for up to a day. If your administrator re-enables a current default model, start Claude Code at least ten minutes after the last check to use the model again. To stop Claude Code from remembering refusals, set [`CLAUDE_CODE_SKIP_MODEL_ACCESS_MEMORY=1`](/docs/en/env-vars).

### When your organization enforces a model allowlist

To limit the startup model checks and their [fallback](#startup-model-checks) to models your `availableModels` list permits, set [`enforceAvailableModels`](/docs/en/model-config#enforce-the-allowlist-for-the-default-model) in managed settings. This applies on the Amazon Bedrock Invoke API and requires Claude Code v2.1.287 or later.

The checks compare each entry with the inference profile ID they would send, including its [region prefix](#cross-region-inference-profile-prefixes), so write each entry as that full ID.

This example permits Opus 4.8 and Sonnet 4.5 for a deployment whose models resolve to `us.` profiles:

```json theme={null}
{
  "availableModels": ["us.anthropic.claude-opus-4-8", "us.anthropic.claude-sonnet-4-5-20250929-v1:0"],
  "enforceAvailableModels": true
}
```

For aliases, version prefixes, and `modelOverrides` entries, see [Pin models for third-party deployments](/docs/en/model-config#pin-models-for-third-party-deployments).

### When a model is disabled mid-session

When Amazon Bedrock rejects your session's model as unavailable to your account, Claude Code switches the session to another model so you can keep working. You see a message that starts with `Switched to <fallback> because <model> is not available`.

If you configured a [fallback model chain](/docs/en/model-config#fallback-model-chains), Claude Code switches to your configured fallback instead.

Without a fallback chain, the request fails instead of switching in cases such as these:

* Your session is on a [pinned model](#4-pin-model-versions) or an [application inference profile ARN](#map-each-model-version-to-an-inference-profile)
* Your session is still on the [specific Sonnet or Opus version you started it on](#start-a-session-on-a-specific-model), such as with the `--model` flag
* In this session, you last set `/model` to a specific [non-default](#4-pin-model-versions) Sonnet or Opus version, such as Opus 4.8
* None of the [models Claude Code tries](#startup-model-checks) is available. In [auto mode](/docs/en/permission-modes#enable-auto-mode-on-bedrock-agent-platform-or-foundry), Claude Code only switches to a model auto mode supports on Amazon Bedrock.

If the request fails because the model is unavailable, run [`/model`](/docs/en/model-config#setting-your-model), highlight a model your account can use, and press `s` to switch this session. A `403` shows as [AWS authentication failed](/docs/en/errors#aws-authentication-failed).

To have rejected requests fail instead of switching, set [`CLAUDE_CODE_DISABLE_MODEL_ACCESS_FALLBACK=1`](/docs/en/env-vars) and remove any fallback model chain you configured.
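
In CI, you may want this behavior for one run without changing your shell. This sketch assumes you have no fallback model chain configured; the `claude_no_fallback` wrapper is a hypothetical name:

```bash
# Hypothetical wrapper: the parentheses run the body in a subshell,
# so the variable applies only to this invocation.
claude_no_fallback() (
  export CLAUDE_CODE_DISABLE_MODEL_ACCESS_FALLBACK=1
  claude "$@"
)
```

Use it in place of `claude`, for example `claude_no_fallback --model opus`.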

## Cross-region inference profile prefixes

On the Amazon Bedrock [Invoke API](https://docs.aws.amazon.com/bedrock/latest/APIReference/API_runtime_InvokeModelWithResponseStream.html), Claude Code resolves its built-in default models to [cross-region inference profile](https://docs.aws.amazon.com/bedrock/latest/userguide/inference-profiles-support.html) IDs. To route model versions through your own inference profiles instead, see [Map each model version to an inference profile](#map-each-model-version-to-an-inference-profile). This table shows the prefix Claude Code prefers for each resolved AWS region:

| AWS region | Prefix |
| :- | :- |
| `us-gov-*` (AWS GovCloud) | `us-gov.` |
| `us-*` | `us.` |
| `eu-*` | `eu.` |
| `ap-*` | `apac.` |
| All other regions | `global.` |

Set `ANTHROPIC_BEDROCK_REGION_PREFIX` to choose the prefix Claude Code tries first. Valid values are `us`, `eu`, `apac`, `jp`, `au`, and `global`. For example, set it to `global` when your account has `global.` profiles enabled but Claude Code would derive a geography-specific one from your AWS region.

This example routes the default models through `global.` profiles:

> [tab] Bash or Zsh
>
> ```bash theme={null}
> export ANTHROPIC_BEDROCK_REGION_PREFIX=global
> # In a us-* region, the primary model now resolves to
> # global.anthropic.claude-opus-5-6 instead of us.anthropic.claude-opus-5-6
> ```

> [tab] PowerShell
>
> ```powershell theme={null}
> $env:ANTHROPIC_BEDROCK_REGION_PREFIX = "global"
> # In a us-* region, the primary model now resolves to
> # global.anthropic.claude-opus-5-6 instead of us.anthropic.claude-opus-5-6
> ```

Whether it comes from your region or from the variable, the preferred prefix is not a guarantee. How Claude Code applies it depends on whether it can check profile availability in your account:

* When Claude Code can [list the inference profiles](#iam-configuration) in your account, it resolves each model in this order:
  1. The profile with your preferred prefix.
  2. Any matching profile, for a model that has no profile with that prefix.
  3. The built-in model ID with your preferred prefix, for a model that has no matching profile at all. Claude Code applies this ID without checking availability at this step; the [startup model checks](#startup-model-checks) still cover the session's default models.
* When profile discovery is unavailable, Claude Code applies the prefix without checking availability. If your account doesn't have inference profiles with that prefix enabled, requests fail with a 400 error.
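
The three-step order above can be sketched as a shell function. This is an illustration rather than Claude Code's actual code, and `resolve_profile` is a hypothetical name. An inference profile ID is a prefix, a period, and the base model ID, so the function compares profiles on that base ID.

```bash theme={null}
# Hypothetical helper, not part of Claude Code.
# Usage: resolve_profile PREFIX BASE_ID [PROFILE_ID...]
resolve_profile() {
  local prefix="$1" base="$2" id
  shift 2
  # 1. The profile with the preferred prefix.
  for id in "$@"; do
    if [ "$id" = "${prefix}.${base}" ]; then
      echo "$id"
      return
    fi
  done
  # 2. Any matching profile (another prefix, a period, then BASE_ID).
  for id in "$@"; do
    case "$id" in
      *."$base") echo "$id"; return ;;
    esac
  done
  # 3. The prefixed ID, with no availability check.
  echo "${prefix}.${base}"
}

# The account lists only a us. profile, so step 2 wins over the global preference.
resolve_profile global anthropic.claude-opus-5-6 us.anthropic.claude-opus-5-6
# prints us.anthropic.claude-opus-5-6
```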

Claude Code doesn't rewrite [`modelOverrides`](#map-each-model-version-to-an-inference-profile) values or the Amazon Bedrock inference profile IDs and ARNs you configure yourself. Anthropic-format model IDs resolve through [the same mapping as the `/model` picker](#map-each-model-version-to-an-inference-profile). Claude Code also ignores `ANTHROPIC_BEDROCK_REGION_PREFIX` in two cases:

* In AWS GovCloud regions, Claude Code always uses `us-gov.`, the only prefix that routes within the GovCloud partition.
* When you set a value that isn't one of the valid values, Claude Code falls back to the region-derived preferred prefix.
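
The region table, the variable, and these two exceptions combine into one decision. The following sketch mirrors the rules described in this section; `preferred_prefix` is a hypothetical helper name, not a Claude Code command.

```bash theme={null}
# Hypothetical helper: print the preferred prefix for an AWS region.
preferred_prefix() {
  local region="$1"
  # GovCloud always uses us-gov., even when the variable is set.
  case "$region" in
    us-gov-*) echo "us-gov."; return ;;
  esac
  # A valid value overrides the region; an invalid or unset value falls through.
  case "${ANTHROPIC_BEDROCK_REGION_PREFIX:-}" in
    us|eu|apac|jp|au|global) echo "${ANTHROPIC_BEDROCK_REGION_PREFIX}."; return ;;
  esac
  # Otherwise derive the prefix from the region table.
  case "$region" in
    us-*) echo "us." ;;
    eu-*) echo "eu." ;;
    ap-*) echo "apac." ;;
    *) echo "global." ;;
  esac
}

ANTHROPIC_BEDROCK_REGION_PREFIX=global preferred_prefix us-gov-west-1  # prints us-gov.
ANTHROPIC_BEDROCK_REGION_PREFIX=invalid preferred_prefix eu-west-1     # prints eu.
```

The GovCloud check comes first because `us-gov-*` regions also match the `us-*` pattern.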

## IAM configuration

Create an IAM policy with the required permissions for Claude Code:

```json theme={null}
{
  "Version": "2012-10-17",
  "Statement": [
    {
      "Sid": "AllowModelAndInferenceProfileAccess",
      "Effect": "Allow",
      "Action": [
        "bedrock:InvokeModel",
        "bedrock:InvokeModelWithResponseStream",
        "bedrock:ListInferenceProfiles",
        "bedrock:GetInferenceProfile"
      ],
      "Resource": [
        "arn:aws:bedrock:*:*:inference-profile/*",
        "arn:aws:bedrock:*:*:application-inference-profile/*",
        "arn:aws:bedrock:*:*:foundation-model/*"
      ]
    },
    {
      "Sid": "AllowMarketplaceSubscription",
      "Effect": "Allow",
      "Action": [
        "aws-marketplace:ViewSubscriptions",
        "aws-marketplace:Subscribe"
      ],
      "Resource": "*",
      "Condition": {
        "StringEquals": {
          "aws:CalledViaLast": "bedrock.amazonaws.com"
        }
      }
    }
  ]
}
```

For more restrictive permissions, limit `Resource` to specific inference profile ARNs.
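
As a sketch, this hypothetical helper prints a statement scoped to one inference profile. The `Sid`, the account ID `111122223333`, and deriving the foundation model ID by dropping the profile's prefix are assumptions, so check the ARNs against your account before attaching the policy.

```bash theme={null}
# Hypothetical helper. Usage: scoped_statement REGION ACCOUNT_ID PROFILE_ID
scoped_statement() {
  local region="$1" account="$2" profile="$3"
  # Assumption: the foundation model ID is the profile ID without its prefix.
  local model="${profile#*.}"
  cat <<EOF
{
  "Sid": "AllowOneInferenceProfile",
  "Effect": "Allow",
  "Action": [
    "bedrock:InvokeModel",
    "bedrock:InvokeModelWithResponseStream",
    "bedrock:GetInferenceProfile"
  ],
  "Resource": [
    "arn:aws:bedrock:${region}:${account}:inference-profile/${profile}",
    "arn:aws:bedrock:*::foundation-model/${model}"
  ]
}
EOF
}

# 111122223333 is a placeholder account ID.
scoped_statement us-east-1 111122223333 us.anthropic.claude-sonnet-4-6
```

The foundation model ARN keeps a wildcard region because a cross-region profile can route requests to more than one region. The statement omits `bedrock:ListInferenceProfiles`, so grant that action separately if you want profile discovery.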

`bedrock:GetInferenceProfile` lets Claude Code resolve an [application inference profile ARN](#map-each-model-version-to-an-inference-profile) to its backing foundation model, so it can select the correct request shape for that model.

If your credentials lack this permission, Claude Code retries once with the alternate shape. Requests still succeed, but each new model adds an extra round trip. Granting the permission avoids the retry. This applies most often to `AWS_BEARER_TOKEN_BEDROCK` deployments, where the token's policy is typically narrower than a full IAM role.

For details, see the [Amazon Bedrock IAM documentation](https://docs.aws.amazon.com/bedrock/latest/userguide/security-iam.html).

> [!NOTE]
>
> Create a dedicated AWS account for Claude Code to simplify cost tracking and access control.

## 1M token context window

These models run with the [1M token context window](https://platform.claude.com/docs/en/build-with-claude/context-windows#context-window-sizes-by-model) by default on Amazon Bedrock, on both the Invoke API and the [Mantle endpoint](#use-the-mantle-endpoint), with no `[1m]` suffix needed:

* Fable models
* Sonnet 5 and later
* Opus 4.7 and later

Haiku 5.5 also runs with the 1M window by default on the Invoke API. An application inference profile ARN gets the 1M window when a [`modelOverrides`](#map-each-model-version-to-an-inference-profile) entry maps the profile's model to that ARN. To keep a 200K window instead, set [`CLAUDE_CODE_DISABLE_1M_CONTEXT=1`](/docs/en/model-config#turn-off-1m-context).

Opus 4.6 and Sonnet 4.6 on the Invoke API reach the 1M window when you select their `[1m]` variant. The [setup wizard](#sign-in-with-bedrock) offers a 1M context option when it pins either model. To enable it for a manually pinned model instead, append `[1m]` to the model ID. See [Pin models for third-party deployments](/docs/en/model-config#pin-models-for-third-party-deployments) for details, including how to use the 1M window without changing the pin.
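
A minimal sketch for a manually pinned Sonnet 4.6, assuming you pin it with `ANTHROPIC_DEFAULT_SONNET_MODEL` and that your account offers the `us.` profile:

```bash theme={null}
# Assumption: ANTHROPIC_DEFAULT_SONNET_MODEL is the variable that holds your Sonnet pin.
# Quote the value so the shell doesn't treat [1m] as a glob pattern.
export ANTHROPIC_DEFAULT_SONNET_MODEL='us.anthropic.claude-sonnet-4-6[1m]'
```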

Before v2.1.287, the Fable models and Opus 4.7 and later ran with a 200K window by default on the Invoke API and reached the 1M window there through a `[1m]` suffix.

## Service tiers

[Amazon Bedrock service tiers](https://docs.aws.amazon.com/bedrock/latest/userguide/service-tiers-inference.html) let you trade off cost against latency. Set `ANTHROPIC_BEDROCK_SERVICE_TIER` to `default`, `flex`, or `priority`:

> [tab] Bash or Zsh
>
> ```bash theme={null}
> export ANTHROPIC_BEDROCK_SERVICE_TIER=priority
> ```

> [tab] PowerShell
>
> ```powershell theme={null}
> $env:ANTHROPIC_BEDROCK_SERVICE_TIER = "priority"
> ```

Claude Code sends the value as the `X-Amzn-Bedrock-Service-Tier` header on every [Invoke API](https://docs.aws.amazon.com/bedrock/latest/APIReference/API_runtime_InvokeModelWithResponseStream.html) request from a session that has the variable set, except for its [model access checks](#startup-model-checks). The variable has no effect on requests to the [Mantle endpoint](#use-the-mantle-endpoint) or through a [Claude apps gateway](/docs/en/claude-apps-gateway). Tier availability varies by model and region.

[Background sessions](/docs/en/agent-view#settings-and-provider) you start from a terminal get an exported value only when the shell that started the [supervisor](/docs/en/agent-view#the-supervisor-process) exported it. To cover them, set `ANTHROPIC_BEDROCK_SERVICE_TIER` in the [`env`](/docs/en/settings-reference#env) block of your settings.
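
As a sketch, this hypothetical helper checks the tier name against the three documented values and prints an `env` block to merge into your settings by hand. It only prints, so it doesn't overwrite an existing settings file.

```bash theme={null}
# Hypothetical helper: print a settings env block for a service tier.
tier_env_block() {
  case "$1" in
    default|flex|priority) ;;
    *) echo "unknown tier: $1" >&2; return 1 ;;
  esac
  cat <<EOF
{
  "env": {
    "ANTHROPIC_BEDROCK_SERVICE_TIER": "$1"
  }
}
EOF
}

tier_env_block priority
```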

## AWS Guardrails

[Amazon Bedrock Guardrails](https://docs.aws.amazon.com/bedrock/latest/userguide/guardrails.html) let you implement content filtering for Claude Code. Create a Guardrail in the [Amazon Bedrock console](https://console.aws.amazon.com/bedrock/) and publish a version. Enable Cross-Region inference on your Guardrail if you're using cross-region inference profiles.

To apply the Guardrail through a [Claude apps gateway](/docs/en/claude-apps-gateway), follow [Apply an Amazon Bedrock guardrail](/docs/en/claude-apps-gateway-config#apply-an-amazon-bedrock-guardrail).

Without a Claude apps gateway, add the Guardrail headers to your [settings file](/docs/en/settings):

```json theme={null}
{
  "env": {
    "ANTHROPIC_CUSTOM_HEADERS": "X-Amzn-Bedrock-GuardrailIdentifier: your-guardrail-id\nX-Amzn-Bedrock-GuardrailVersion: 1"
  }
}
```
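
To try the headers in a single shell session first, a minimal sketch follows. It assumes that exporting the variable has the same effect as setting it in the `env` block, and `your-guardrail-id` is a placeholder.

```bash theme={null}
# Assumption: an exported value behaves like the settings env entry.
# $'...' quoting turns \n into a real newline, giving one header per line.
export ANTHROPIC_CUSTOM_HEADERS=$'X-Amzn-Bedrock-GuardrailIdentifier: your-guardrail-id\nX-Amzn-Bedrock-GuardrailVersion: 1'
```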

When the Guardrail blocks a response partway through, the text streamed so far stays, and the reply ends with the message you configured on the Guardrail for blocked responses.

## Use the Mantle endpoint

Mantle is an Amazon Bedrock endpoint that serves Claude models through the native Anthropic API shape rather than the Amazon Bedrock Invoke API. It uses the same [AWS credentials](#2-configure-aws-credentials) and [`awsAuthRefresh` configuration](#advanced-credential-configuration).

Mantle has its own IAM actions under the `bedrock-mantle:` prefix, so the `bedrock:` actions in [IAM configuration](#iam-configuration) don't cover it. Grant your IAM identity `bedrock-mantle:CreateInference` for inference and `bedrock-mantle:CountTokens` for token counting. See [Making inference requests](https://docs.aws.amazon.com/bedrock/latest/userguide/inference.html) and [Counting tokens](https://docs.aws.amazon.com/bedrock/latest/userguide/count-tokens.html) in the AWS documentation, and the [service authorization reference](https://docs.aws.amazon.com/service-authorization/latest/reference/list_amazonbedrockpoweredbyawsmantle.html) for every Mantle action.
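
A minimal sketch of a policy that grants those two actions. The file name, the `Sid`, and the wildcard `Resource` are assumptions; the service authorization reference lists any narrower resource types you can use instead.

```bash theme={null}
# Hypothetical file name and Sid. Assumption: "*" is acceptable for your account.
cat > mantle-policy.json <<'EOF'
{
  "Version": "2012-10-17",
  "Statement": [
    {
      "Sid": "AllowMantleInference",
      "Effect": "Allow",
      "Action": [
        "bedrock-mantle:CreateInference",
        "bedrock-mantle:CountTokens"
      ],
      "Resource": "*"
    }
  ]
}
EOF
```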

### Enable Mantle

With AWS credentials already configured, set `CLAUDE_CODE_USE_MANTLE` and your AWS region:

> [tab] Bash or Zsh
>
> ```bash theme={null}
> export CLAUDE_CODE_USE_MANTLE=1
> export AWS_REGION=us-east-1
> ```

> [tab] PowerShell
>
> ```powershell theme={null}
> $env:CLAUDE_CODE_USE_MANTLE = "1"
> $env:AWS_REGION = "us-east-1"
> ```

Claude Code constructs the endpoint URL from the AWS region, which it resolves with the same precedence as the [Amazon Bedrock setup above](#3-configure-claude-code). To override the URL for a custom endpoint or gateway, set `ANTHROPIC_BEDROCK_MANTLE_BASE_URL`.

To confirm Mantle is active, run `/status` inside Claude Code and check that the provider line shows `Amazon Bedrock (Mantle)`.

### Select a Mantle model

Mantle uses model IDs prefixed with `anthropic.` and without a version suffix, for example `anthropic.claude-sonnet-5` or `anthropic.claude-haiku-4-5`. The models available to your account depend on what your organization has been granted. For each model's ID and access requirements, see [Supported models](https://platform.claude.com/docs/en/build-with-claude/claude-in-amazon-bedrock#supported-models) in the API docs.

Set the model with the `--model` flag or with `/model` inside Claude Code:

```bash theme={null}
claude --model anthropic.claude-haiku-4-5
```

### Run Mantle alongside the Invoke API

The models available to you on Mantle may not include every model you use today. If you connect without a gateway, set both `CLAUDE_CODE_USE_BEDROCK` and `CLAUDE_CODE_USE_MANTLE` to call Mantle and the Invoke API from the same session. Model IDs that match the Mantle format are routed to Mantle, and all other model IDs go to the Amazon Bedrock Invoke API.

> [tab] Bash or Zsh
>
> ```bash theme={null}
> export CLAUDE_CODE_USE_BEDROCK=1
> export CLAUDE_CODE_USE_MANTLE=1
> ```

> [tab] PowerShell
>
> ```powershell theme={null}
> $env:CLAUDE_CODE_USE_BEDROCK = "1"
> $env:CLAUDE_CODE_USE_MANTLE = "1"
> ```

To surface a Mantle model in the `/model` picker, list its ID in `availableModels` in your [settings file](/docs/en/settings). This setting also restricts the picker to the listed entries. The Mantle ID `anthropic.claude-haiku-4-5` and the bare `haiku` alias resolve to the same model family, so listing the ID removes the alias from the picker: the merge keeps only the more specific entry (see [Merge behavior](/docs/en/model-config#merge-behavior)). Also list version prefixes or full IDs for the versions you want to keep selectable:

```json theme={null}
{
  "availableModels": ["opus", "sonnet", "claude-haiku-4-5", "anthropic.claude-haiku-4-5"]
}
```

Entries with the `anthropic.` prefix are added as custom picker options, and the ones that match the Mantle format are routed to Mantle. Replace `anthropic.claude-haiku-4-5` with the model ID your account has been granted. See [Restrict model selection](/docs/en/model-config#restrict-model-selection) for how `availableModels` interacts with other model settings.

When both providers are active, `/status` shows `Amazon Bedrock + Amazon Bedrock (Mantle)`.
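
The routing rule for a session with both providers can be sketched as follows. `route_model` is a hypothetical name. Mantle IDs are prefixed with `anthropic.` and have no version suffix, unlike IDs such as `us.anthropic.claude-sonnet-4-5-20250929-v1:0`.

```bash theme={null}
# Hypothetical helper: guess which endpoint a model ID goes to.
route_model() {
  case "$1" in
    # A version suffix such as -v1:0 is not the Mantle format.
    anthropic.*-v[0-9]*) echo "invoke" ;;
    # Mantle format: anthropic. prefix and no version suffix.
    anthropic.*) echo "mantle" ;;
    # Everything else, including inference profile IDs.
    *) echo "invoke" ;;
  esac
}

route_model anthropic.claude-haiku-4-5      # prints mantle
route_model us.anthropic.claude-sonnet-4-6  # prints invoke
```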

### Route Mantle through a gateway

If your organization routes model traffic through a centralized [LLM gateway](/docs/en/llm-gateway) that injects AWS credentials server-side, disable client-side authentication so Claude Code sends requests without SigV4 signatures or `x-api-key` headers:

> [tab] Bash or Zsh
>
> ```bash theme={null}
> export CLAUDE_CODE_USE_MANTLE=1
> export CLAUDE_CODE_SKIP_MANTLE_AUTH=1
> export ANTHROPIC_BEDROCK_MANTLE_BASE_URL=https://your-gateway.example.com
> ```

> [tab] PowerShell
>
> ```powershell theme={null}
> $env:CLAUDE_CODE_USE_MANTLE = "1"
> $env:CLAUDE_CODE_SKIP_MANTLE_AUTH = "1"
> $env:ANTHROPIC_BEDROCK_MANTLE_BASE_URL = "https://your-gateway.example.com"
> ```

## Auto mode checks

By default in [auto mode](/docs/en/permission-modes#enable-auto-mode-on-bedrock-agent-platform-or-foundry), Claude Code asks Amazon Bedrock to check Claude's actions before they run. For what happens in a session without the checks, see [Server-side classifier review](/docs/en/permission-modes#server-side-classifier-review).

To confirm the checks are running for the main conversation, use the test that matches how you connect:

* **Directly**: on Claude Code v2.1.319 or later, send a prompt in auto mode on a [supported model](/docs/en/permission-modes#enable-auto-mode-on-bedrock-agent-platform-or-foundry) and wait for the reply. Then run `/status` and look for `Enabled` in the **Auto mode server** row.
* **Through a gateway or proxy**: follow [Debug auto mode checks](/docs/en/llm-gateway-protocol#debug-auto-mode-checks).

### Auto mode checks for subagents

In auto mode, Claude Code doesn't ask Amazon Bedrock to check subagents on Sonnet 4.5, Opus 4.1, or older models. To get the checks for a subagent, [set its `model` field](/docs/en/sub-agents#choose-a-model) to the full ID of a newer model, such as Sonnet 5.

Checks for subagents on Haiku 4.5 and Opus 4.5 require Claude Code v2.1.341 or later.
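
A minimal sketch of a project subagent with an explicit `model` field. The subagent name, description, and prompt are hypothetical, and the model ID is an assumption: replace it with the full ID of a newer model your account offers.

```bash theme={null}
# Assumption: replace with a full model ID available in your account.
model_id="us.anthropic.claude-sonnet-4-6"

# Hypothetical subagent. This overwrites a file with the same name.
mkdir -p .claude/agents
cat > .claude/agents/example-reviewer.md <<EOF
---
name: example-reviewer
description: Reviews code changes for bugs
model: ${model_id}
---
Review the changed files and report likely bugs.
EOF
```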

## Troubleshooting

### Authentication loop with SSO and corporate proxies

If browser sign-in tabs keep opening when you use AWS SSO, remove the `awsAuthRefresh` setting from your [settings file](/docs/en/settings). Before you start Claude Code, run `aws sso login --profile=your-profile-name` in your shell with the name of your AWS profile.

The loop can occur when corporate VPNs or TLS inspection proxies interrupt the SSO browser flow. When a later request finds the credentials still expired, Claude Code re-runs `awsAuthRefresh`, which opens another tab.
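
One way to keep the sign-in outside Claude Code is a small wrapper, sketched here. `claude_with_sso` is a hypothetical name, and the sketch assumes Claude Code picks up your profile from the standard `AWS_PROFILE` variable.

```bash theme={null}
# Hypothetical wrapper. Usage: claude_with_sso PROFILE [claude arguments...]
claude_with_sso() {
  local profile="$1"
  shift
  # Finish the browser sign-in first, and stop if it fails.
  aws sso login --profile="$profile" || return 1
  # Assumption: Claude Code reads credentials for the profile in AWS_PROFILE.
  AWS_PROFILE="$profile" claude "$@"
}
```

Run it as `claude_with_sso your-profile-name`.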

### Certificate errors behind a TLS-inspecting proxy

Claude Code applies your [CA certificate store](/docs/en/network-config#ca-certificate-store) configuration to its requests to AWS, including:

* Model discovery
* Token counting
* The STS and SSO role-credential calls that resolve your AWS credentials
* The [setup wizard](#sign-in-with-bedrock)'s credential verification and model checks

For these requests, a corporate root certificate in your OS trust store or `NODE_EXTRA_CA_CERTS` bundle needs no Amazon Bedrock-specific setup.
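
If the root certificate isn't in your OS trust store, a minimal sketch of the bundle option follows. The path is hypothetical, and the file is assumed to be in PEM format.

```bash theme={null}
# Hypothetical path to a PEM file that holds your corporate root certificate.
export NODE_EXTRA_CA_CERTS="$HOME/certs/corporate-root-ca.pem"

# Warn before starting Claude Code if the file can't be read.
[ -r "$NODE_EXTRA_CA_CERTS" ] || echo "cannot read $NODE_EXTRA_CA_CERTS" >&2
```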

Before v2.1.260, Claude Code applied your CA configuration to these requests only when they went through a configured proxy, and on a direct connection they trusted only the runtime's default certificate store.

Before v2.1.261, the credential lookup behind the setup wizard's model checks with the **Use credentials already in my environment** option still trusted only the runtime's default certificate store. Behind a TLS-inspecting proxy whose root certificate is only in the OS store, the affected requests failed with `unable to get local issuer certificate`, or the wizard showed models as `unreachable`, while inference requests succeeded. Update to v2.1.261 or later.

### Region issues

If a model isn't available in your AWS region:

* Check model availability: `aws bedrock list-inference-profiles --region your-region`
* Set `AWS_REGION` to a supported region, such as `us-east-1`
* Consider using inference profiles for cross-region access

If you receive the error `on-demand throughput isn't supported`:

* Specify the model as an [inference profile](https://docs.aws.amazon.com/bedrock/latest/userguide/inference-profiles-support.html) ID

### The provided model identifier is invalid

`The provided model identifier is invalid` means Amazon Bedrock doesn't recognize the model ID in your region.

The error shows the invalid ID in parentheses:

```text theme={null}
API Error (us.anthropic.claude-sonnet-4-6): 400 The provided model identifier is invalid. Try /model to switch to us.anthropic.claude-sonnet-4-5-20250929-v1:0.
```

To switch to a model ID that your region offers, follow these steps:

1. In your shell, list the IDs your region offers with `aws bedrock list-inference-profiles --region your-region`. The command needs the [`bedrock:ListInferenceProfiles` permission](#iam-configuration).
2. Replace the invalid ID with one from the list, either [where you set the model](/docs/en/model-config#setting-your-model) or in your [pinned model variables](#4-pin-model-versions).
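
The lookup in step 1 can be narrowed to IDs only, as in this sketch. Both function names are hypothetical, and filtering on the string `anthropic` is an assumption about how the profile IDs are named.

```bash theme={null}
# Hypothetical helper: print one Anthropic inference profile ID per line.
list_claude_profiles() {
  aws bedrock list-inference-profiles --region "$1" \
    --query 'inferenceProfileSummaries[].inferenceProfileId' --output text |
    tr '\t' '\n' | grep anthropic
}

# Hypothetical helper: succeed only if the region lists this exact ID.
profile_available() {
  list_claude_profiles "$1" | grep -Fxq "$2"
}
```

For example, `profile_available us-east-1 us.anthropic.claude-sonnet-4-6 || echo "not listed"` tells you whether to replace that ID.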

### Streaming errors behind a gateway or proxy

Amazon Bedrock streams `InvokeModelWithResponseStream` responses in a binary event-stream format with the header `Content-Type: application/vnd.amazon.eventstream`. A gateway or proxy between Claude Code and Amazon Bedrock must forward the response body and its headers, including `Content-Type`, as Amazon Bedrock sent them.

If the gateway rewrites `Content-Type` to another value, Claude Code rejects the response with an error that begins `Bedrock streaming response has content-type`, naming the value it received. The common rewrite is `text/event-stream`, from an integration that re-emits the stream as server-sent events. For the `CLAUDE_CODE_DISABLE_BEDROCK_CONTENT_TYPE_GUARD` variable that the error message names, see [Bedrock streaming response has an unexpected content-type](/docs/en/errors#bedrock-streaming-response-has-an-unexpected-content-type).

If the gateway drops or blanks the header instead, Claude Code assumes the body is Amazon Bedrock's event stream and decodes it, so a body the gateway passed through unmodified keeps streaming.

If a gateway that drops the header also re-emits the stream as server-sent events, Claude Code can't decode the body and falls back to a slower non-streaming path on every turn: each response appears only once it is complete instead of streaming in. In that case, set [`CLAUDE_CODE_DISABLE_BEDROCK_CONTENT_TYPE_DEFAULT=1`](/docs/en/env-vars) so Claude Code reads the body as server-sent events instead.

To fix the error or the fallback, configure the gateway to forward the `InvokeModelWithResponseStream` response body and its `Content-Type` header unmodified.
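
To see which case applies, you can inspect the response headers your gateway returns. This sketch assumes you have already captured those headers as text; `check_stream_headers` and its output labels are hypothetical. It looks only at the header, so it can't tell whether the body was re-encoded.

```bash theme={null}
# Hypothetical helper: read raw response headers on stdin and classify Content-Type.
check_stream_headers() {
  local value
  # Strip carriage returns, then print the first Content-Type value (case-insensitive name).
  value=$(tr -d '\r' | awk 'tolower($0) ~ /^content-type:/ { sub(/^[^:]*:[ \t]*/, ""); print; exit }')
  case "$value" in
    application/vnd.amazon.eventstream*) echo "ok" ;;
    "") echo "missing" ;;
    *) echo "rewritten: $value" ;;
  esac
}

printf 'HTTP/1.1 200 OK\r\nContent-Type: text/event-stream\r\n' | check_stream_headers
# prints rewritten: text/event-stream
```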

A gateway that converts the stream to server-sent events is no longer serving the Amazon Bedrock API. If it also accepts Anthropic Messages API requests, connect to it as an [LLM gateway](/docs/en/llm-gateway-connect) with `ANTHROPIC_BASE_URL` instead of `CLAUDE_CODE_USE_BEDROCK`.

### Zero token counts in /context

The `/context` command counts tokens for each tool group by sending the tool schemas to the Amazon Bedrock count-tokens API. On Claude Code versions before v2.1.196, Amazon Bedrock rejected that request because the schemas carried fields its count-tokens API doesn't accept, so every tool group showed 0 tokens.

Update to v2.1.196 or later.
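
To check whether an installed version is new enough, a minimal sketch follows. `version_at_least` is a hypothetical helper, and it assumes your `sort` supports version ordering with `-V`.

```bash theme={null}
# Hypothetical helper. Usage: version_at_least INSTALLED MINIMUM
# Assumption: sort -V is available. Succeeds when MINIMUM sorts first or the two are equal.
version_at_least() {
  [ "$(printf '%s\n%s\n' "$1" "$2" | sort -V | head -n 1)" = "$2" ]
}
```

Assuming `claude --version` prints the version number first, run `version_at_least "$(claude --version | cut -d' ' -f1)" 2.1.196 || echo "update needed"`.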

### Mantle endpoint errors

If `/status` doesn't show `Amazon Bedrock (Mantle)` after you set `CLAUDE_CODE_USE_MANTLE`, the variable isn't reaching the `claude` process. Confirm it is exported in the shell where you launched `claude`, or set it in the `env` block of your [settings file](/docs/en/settings).
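
A variable that is assigned but not exported is visible to `echo` yet never reaches `claude`. This sketch uses `printenv`, which runs as a child process and so sees only exported variables; `mantle_exported` is a hypothetical name.

```bash theme={null}
# Hypothetical helper: report whether child processes can see the variable.
mantle_exported() {
  if printenv CLAUDE_CODE_USE_MANTLE >/dev/null; then
    echo "exported"
  else
    echo "not exported"
  fi
}

mantle_exported
```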

To fix a `403` from the Mantle endpoint, check whether the error names an IAM action:

* If the error names a `bedrock-mantle:` action, grant your IAM identity that action.
* If the error names no action and your credentials are valid, your AWS account has not been granted access to the model you requested. Contact your AWS account team to request access.

A `400` that names the model ID means that model isn't served on Mantle. Mantle has its own model lineup separate from the standard Amazon Bedrock catalog, so inference profile IDs such as `us.anthropic.claude-sonnet-4-6` don't work.

To fix the `400`, check whether you connect through a gateway:

* **Without a gateway**: use a [Mantle-format ID](#select-a-mantle-model) that Mantle serves, or [run Mantle alongside the Invoke API](#run-mantle-alongside-the-invoke-api) to send IDs in other formats to that API.
* **Through a gateway**: ask its operator which model IDs to use.

## Additional resources

* [Amazon Bedrock documentation](https://docs.aws.amazon.com/bedrock/)
* [Amazon Bedrock pricing](https://aws.amazon.com/bedrock/pricing/)
* [Amazon Bedrock inference profiles](https://docs.aws.amazon.com/bedrock/latest/userguide/inference-profiles-support.html)
* [Amazon Bedrock token burndown and quotas](https://docs.aws.amazon.com/bedrock/latest/userguide/quotas-token-burndown.html)
* [Claude Code on Amazon Bedrock: Quick Setup Guide](https://builder.aws.com/content/2tXkZKrZzlrlu0KfH8gST5Dkppq/claude-code-on-amazon-bedrock-quick-setup-guide)
* [Claude Code Monitoring Implementation (Amazon Bedrock)](https://github.com/aws-solutions-library-samples/guidance-for-claude-code-with-amazon-bedrock/blob/main/assets/docs/MONITORING.md)