# Track team usage with analytics
Source: https://code.claude.com/docs/en/analytics

View Claude Code usage metrics, track adoption, and measure engineering velocity in the analytics dashboard.

Claude Code provides analytics dashboards that help organizations understand developer usage patterns, track contribution metrics, and measure how Claude Code affects engineering velocity. Open the dashboard for your plan:

| Plan | Dashboard URL | Includes | Read more |
| - | - | - | - |
| Claude for Teams / Enterprise | [claude.ai/analytics/claude-code](https://claude.ai/analytics/claude-code) | Usage metrics, contribution metrics with GitHub integration, leaderboard, data export | [Details](#access-analytics-for-team-and-enterprise) |
| API (Claude Console) | [platform.claude.com/claude-code](https://platform.claude.com/claude-code) | Usage metrics, spend tracking, team insights | [Details](#access-analytics-for-api-customers) |

Code Review has its own dashboard. For review activity and spend, see [View usage](/docs/en/code-review-costs#view-usage).

## Access analytics for Team and Enterprise

Navigate to [claude.ai/analytics/claude-code](https://claude.ai/analytics/claude-code). Admins and Owners can view the dashboard.

The Team and Enterprise dashboard includes:

* **Usage metrics**: lines of code accepted, suggestion accept rate, daily active users and sessions
* **Contribution metrics**: PRs and lines of code shipped with Claude Code assistance, with [GitHub integration](#enable-contribution-metrics)
* **Leaderboard**: top contributors by pull requests or lines of code
* **Data export**: download contribution data as CSV for custom reporting

For per-user token counts and cost estimates, configure [OpenTelemetry export](/docs/en/monitoring-usage) or export the [spend report](https://support.claude.com/en/articles/12883420-view-usage-analytics-for-team-and-enterprise-plans) from your organization's analytics settings. The spend report lists token usage and estimated usage-credit spend per user and per model.

### Enable contribution metrics

Contribution metrics are in public beta and available on Claude for Teams and Claude for Enterprise plans. Usage through the Claude Console API or third-party integrations is not included.

Contribution metrics cover repositories hosted on github.com. For repositories on [GitHub Enterprise Server](/docs/en/github-enterprise-server), the analytics dashboard shows usage metrics only.

> [!WARNING]
>
> Contribution metrics are not available for organizations that use [Zero Data Retention](/docs/en/zero-data-retention) or [customer-managed encryption keys](https://platform.claude.com/docs/en/manage-claude/cmek). For these organizations, the analytics dashboard shows usage metrics only.

To see PRs and lines of code shipped with Claude Code assistance, connect your GitHub organization. A GitHub admin installs the GitHub app, and an Owner configures the analytics settings:

**1. Install the GitHub app**

Install the Claude GitHub app on your organization's GitHub account at [github.com/apps/claude](https://github.com/apps/claude).

**2. Enable Claude Code analytics**

Go to [claude.ai/admin-settings/claude-code](https://claude.ai/admin-settings/claude-code) and enable the Claude Code analytics feature.

**3. Enable GitHub analytics**

On the same page, enable the "GitHub analytics" toggle.

**4. Authenticate with GitHub**

Complete the GitHub authentication flow and select which GitHub organizations to include in the analysis. If your GitHub organization isn't listed, ask one of its owners to [link it to your Claude organization](/docs/en/admin-setup#connected-github-accounts).

Data typically appears within 24 hours after you complete these steps, and it updates daily. If you see a "Data processing in progress" message, check back in a few days. If data still doesn't appear, ask a GitHub admin to confirm that the Claude GitHub app is installed.

### Review summary metrics

The dashboard displays these summary metrics:

* **PRs with Claude Code**: merged pull requests that contain at least one line of code written with Claude Code. One card shows the count, and another shows the share of all merged PRs.
* **LOC with Claude Code**: total lines of code (LOC) written with Claude Code assistance across all merged PRs. Only "effective lines" count: lines with more than 3 characters after normalization.
* **Suggestion accept rate**: percentage of Edit, Write, and NotebookEdit permission decisions that were approvals, including approvals by a permission mode, rule, or hook.
* **Lines of code accepted**: total lines of code that Claude Code's Edit and Write tools added or removed in accepted edits. This excludes rejected suggestions, and lines deleted later don't reduce the total.
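
The definitions above can be sketched as plain arithmetic. This is a minimal illustration, not the dashboard's implementation: the function names, input shapes, and sample values are hypothetical, and `normalize` assumes the whitespace, quote, and case rules described under [PR attribution](#pr-attribution).

```python
def normalize(line: str) -> str:
    # Assumption: collapse whitespace, unify quote style, and lowercase.
    return " ".join(line.split()).replace("'", '"').lower()


def prs_with_claude_code(prs: list[list[str]]) -> tuple[int, float]:
    """Each PR is a list of its Claude Code lines (hypothetical shape)."""
    count = sum(1 for lines in prs if lines)
    return count, (100 * count / len(prs) if prs else 0.0)


def loc_with_claude_code(prs: list[list[str]]) -> int:
    # Only "effective lines" count: more than 3 characters once normalized.
    return sum(len(normalize(line)) > 3 for lines in prs for line in lines)


def suggestion_accept_rate(decisions: list[tuple[str, bool]]) -> float:
    """Each decision is (tool name, approved); other tools are ignored."""
    tools = {"Edit", "Write", "NotebookEdit"}
    relevant = [approved for tool, approved in decisions if tool in tools]
    return 100 * sum(relevant) / len(relevant) if relevant else 0.0


def lines_accepted(edits: list[tuple[str, int, int, bool]]) -> int:
    """Each edit is (tool name, added, removed, accepted)."""
    return sum(
        added + removed
        for tool, added, removed, accepted in edits
        if accepted and tool in {"Edit", "Write"}
    )


# Hypothetical sample data.
prs = [["def add(a, b):", "    return a + b", "}"], [], ["x = 1", "  )"], []]
decisions = [("Edit", True), ("Write", True), ("NotebookEdit", False),
             ("Edit", True), ("Bash", False)]
edits = [("Edit", 10, 4, True), ("Write", 30, 0, True),
         ("Edit", 8, 2, False), ("NotebookEdit", 5, 0, True)]

print(prs_with_claude_code(prs))          # (2, 50.0)
print(loc_with_claude_code(prs))          # 3
print(suggestion_accept_rate(decisions))  # 75.0
print(lines_accepted(edits))              # 44
```

NotebookEdit decisions count toward the accept rate, but only Edit and Write contribute to lines of code accepted.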

### Explore the charts

With [contribution metrics](#enable-contribution-metrics) enabled, the dashboard includes these charts:

* **Total PRs per user**: PRs merged per day divided by daily active users
* **PRs with Claude Code**: each day's merged PRs with Claude Code compared to **All PRs**
* **Leaderboard**: the top 10 users by **All PRs** count, with the percentage of each user's PRs made with Claude Code

To count lines of code in place of PRs, select the **Lines of code** view on the **PRs with Claude Code** or **Leaderboard** chart.
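
As a rough sketch of how the **Total PRs per user** and **Leaderboard** values relate to raw PR data, the example below assumes a hypothetical list of `(author, used_claude_code)` pairs. The function names, sample values, zero handling, and tie order are assumptions.

```python
from collections import Counter


def prs_per_user(merged_prs: int, daily_active_users: int) -> float:
    # Assumption: report 0 on days with no active users.
    return merged_prs / daily_active_users if daily_active_users else 0.0


def leaderboard(prs: list[tuple[str, bool]], top: int = 10) -> list[tuple[str, int, float]]:
    """Rank by all PRs, then show the percentage made with Claude Code."""
    all_prs = Counter(author for author, _ in prs)
    with_claude = Counter(author for author, used in prs if used)
    return [
        (author, total, 100 * with_claude[author] / total)
        for author, total in all_prs.most_common(top)
    ]


# Hypothetical sample data.
prs = [("ana", True), ("ana", True), ("ana", False), ("ana", True),
       ("ben", True), ("ben", False), ("cy", False)]

print(prs_per_user(18, 12))  # 1.5
print(leaderboard(prs))      # [('ana', 4, 75.0), ('ben', 2, 50.0), ('cy', 1, 0.0)]
```

Because the ranking uses **All PRs**, a user with a low Claude Code percentage can still appear near the top.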

To download contribution data for all users as a CSV file, click the **Export all users** button on the **Leaderboard** chart.

### PR attribution

When contribution metrics are enabled, Claude Code analyzes pull requests merged into any branch to find code written with Claude Code. It matches each PR's added lines against Claude Code sessions that edited the same files.

Matching rules include:

* **Time window**: only sessions from 21 days before to 2 days after the PR merge date count toward that PR
* **Normalization**: lines still match if they differ only in extra whitespace, quote style, or letter case
* **Rewritten code**: a line that developers rewrote by more than 20% isn't attributed to Claude Code
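
The time window and normalization rules above can be sketched as a per-line check. This is an approximation, not Claude Code's matching algorithm: the `Session` shape and function names are hypothetical, and the sketch leaves out the 20% rewrite rule.

```python
from dataclasses import dataclass
from datetime import date, timedelta


@dataclass
class Session:
    """Hypothetical record of the lines a session wrote, keyed by file path."""
    day: date
    lines_by_path: dict[str, list[str]]


def normalize(line: str) -> str:
    # Ignore extra whitespace, quote style, and letter case.
    return " ".join(line.split()).replace("'", '"').lower()


def in_window(session_day: date, merge_day: date) -> bool:
    # From 21 days before to 2 days after the merge date.
    return merge_day - timedelta(days=21) <= session_day <= merge_day + timedelta(days=2)


def is_attributed(pr_line: str, path: str, merge_day: date, sessions: list[Session]) -> bool:
    target = normalize(pr_line)
    for session in sessions:
        if not in_window(session.day, merge_day):
            continue
        # Only compare against lines the session wrote in the same file.
        for line in session.lines_by_path.get(path, []):
            if normalize(line) == target:
                return True
    return False


sessions = [Session(date(2025, 3, 10), {"app.py": ["print('Hello,  World')"]})]
line = 'PRINT("hello, world")'

print(is_attributed(line, "app.py", date(2025, 3, 15), sessions))    # True
print(is_attributed(line, "other.py", date(2025, 3, 15), sessions))  # False: different file
print(is_attributed(line, "app.py", date(2025, 4, 1), sessions))     # False: outside window
```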

#### Excluded files

Claude Code doesn't analyze files whose name or path looks auto-generated, such as:

* Lock files: `package-lock.json`, `yarn.lock`, `Cargo.lock`, and similar
* Generated code: Protobuf outputs, build artifacts, minified files
* Build directories: `dist/`, `build/`, `node_modules/`, `target/`
* Test fixtures: snapshots, cassettes, mock data
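
A name-and-path filter like this one might be sketched as follows. The lock files and build directories come from the list above; the function name is hypothetical, and the actual exclusion rules may differ.

```python
from pathlib import PurePosixPath

LOCK_FILES = {"package-lock.json", "yarn.lock", "Cargo.lock"}
BUILD_DIRS = {"dist", "build", "node_modules", "target"}


def looks_auto_generated(path: str) -> bool:
    """Hypothetical check based only on the file's name and parent directories."""
    p = PurePosixPath(path)
    if p.name in LOCK_FILES:
        return True
    return bool(set(p.parts[:-1]) & BUILD_DIRS)


print(looks_auto_generated("web/yarn.lock"))      # True
print(looks_auto_generated("web/dist/index.js"))  # True
print(looks_auto_generated("src/build.py"))       # False
```

Checking whole directory components, rather than substrings, keeps a source file such as `src/build.py` from being excluded.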

### Access data programmatically

On the Enterprise plan, the [Claude Enterprise Analytics API](https://platform.claude.com/docs/en/api/admin/analytics) returns per-user engagement, usage, and cost reports for your organization across Claude surfaces, including Claude Code. In [**Organization settings > API**](https://claude.ai/admin-settings/api-access), a Primary Owner turns on the **Analytics API** toggle and creates a key with the `read:analytics` scope. The API isn't available on the Teams plan.
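
A minimal sketch of calling the API with that key is below. It sends the key in an `x-api-key` header along with the `anthropic-version` header, and decodes the JSON response. The helper names are hypothetical, and you supply the report URL and query parameters from the API reference.

```python
import json
from urllib.parse import urlencode
from urllib.request import Request, urlopen


def build_request(report_url: str, api_key: str, params: dict[str, str]) -> Request:
    """Hypothetical helper: build a GET request for one report."""
    url = f"{report_url}?{urlencode(params)}" if params else report_url
    return Request(url, headers={"x-api-key": api_key, "anthropic-version": "2026-10-21"})


def fetch_report(report_url: str, api_key: str, params: dict[str, str]) -> dict:
    """Hypothetical helper: send the request and decode the JSON body."""
    with urlopen(build_request(report_url, api_key, params), timeout=30) as response:
        return json.load(response)
```

Read the key from an environment variable or secret store rather than hard-coding it in the script.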

## Access analytics for API customers

API customers using the Claude Console can access analytics at [platform.claude.com/claude-code](https://platform.claude.com/claude-code). The Developer, Billing, Admin, Owner, and Primary Owner roles can open the dashboard. To pull daily per-user metrics programmatically, use the [Claude Code Analytics API](https://platform.claude.com/docs/en/build-with-claude/claude-code-analytics-api) with an Admin API key.
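
The sketch below shows one way to page through a single day of per-user records. It uses the `x-api-key` and `anthropic-version` headers, the `starting_at` and `page` parameters, and the `data`, `has_more`, and `next_page` response fields. The helper names are hypothetical.

```python
import json
from collections.abc import Callable, Iterator
from urllib.parse import urlencode
from urllib.request import Request, urlopen

URL = "https://api.anthropic.com/v1/organizations/usage_report/claude_code"


def http_get(url: str, admin_key: str) -> dict:
    # Headers for an Admin API key.
    headers = {"x-api-key": admin_key, "anthropic-version": "2026-10-21"}
    with urlopen(Request(url, headers=headers), timeout=30) as response:
        return json.load(response)


def daily_records(
    day: str, admin_key: str, get: Callable[[str, str], dict] = http_get
) -> Iterator[dict]:
    """Yield every record for one day (YYYY-MM-DD), following the page cursor."""
    params = {"starting_at": day}
    while True:
        body = get(f"{URL}?{urlencode(params)}", admin_key)
        yield from body["data"]
        if not body.get("has_more"):
            return
        params["page"] = body["next_page"]
```

For example, `list(daily_records("2025-03-01", admin_key))` collects all pages for that day. Passing a stub as `get` lets you test the paging logic without network access.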

The Console dashboard displays these usage and spend metrics:

* **Lines of code accepted**: total lines of code that Claude Code's Edit and Write tools added or removed in accepted edits. This excludes rejected suggestions, and lines deleted later don't reduce the total.
* **Suggestion accept rate**: percentage of Edit, Write, and NotebookEdit permission decisions that were approvals, including approvals by a permission mode, rule, or hook.
* **Active users** and **Sessions**: daily counts of active users and Claude Code sessions.
* **Spend**: daily API costs in dollars.

### View team insights

The team insights table shows these per-user columns for the date range you select at the top of the dashboard, by default the last 30 days:

* **Members**: users and API keys with reported Claude Code usage in that range. API key users appear by key name, and OAuth users appear by email address.
* **Spend**: per-user total API costs.
* **Lines accepted**: per-user total of lines that the Edit and Write tools added or removed in accepted edits.

> [!NOTE]
>
> Spend figures in the Console dashboard are estimates for analytics purposes. For actual costs, refer to the [Cost page](https://platform.claude.com/cost).
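
The team insights columns amount to a per-member rollup over a date range. This sketch uses a hypothetical `Usage` record and takes the first and last day of the selected date range; the names and sample values are illustrative only.

```python
from dataclasses import dataclass
from datetime import date
from decimal import Decimal


@dataclass
class Usage:
    """Hypothetical daily usage record for one member."""
    day: date
    member: str  # Key name for API key users, email address for OAuth users.
    spend: Decimal
    added: int    # Lines added in accepted edits.
    removed: int  # Lines removed in accepted edits.


def team_insights(records: list[Usage], start: date, end: date) -> dict[str, tuple[Decimal, int]]:
    """Map each member to (spend, lines accepted) within the range."""
    table: dict[str, tuple[Decimal, int]] = {}
    for r in records:
        if start <= r.day <= end:
            spend, lines = table.get(r.member, (Decimal("0"), 0))
            table[r.member] = (spend + r.spend, lines + r.added + r.removed)
    return table


records = [
    Usage(date(2025, 3, 30), "ana@example.com", Decimal("1.25"), 40, 10),
    Usage(date(2025, 3, 31), "ana@example.com", Decimal("0.75"), 20, 0),
    Usage(date(2025, 3, 15), "ci-bot", Decimal("3.00"), 5, 5),
    Usage(date(2025, 2, 1), "ana@example.com", Decimal("9.00"), 100, 0),  # Out of range.
]

for member, (spend, lines) in team_insights(records, date(2025, 3, 2), date(2025, 3, 31)).items():
    print(member, spend, lines)
# ana@example.com 2.00 70
# ci-bot 3.00 10
```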

### Troubleshoot an empty Console dashboard

If the team insights table shows "No team members found" or the Claude Code Analytics API returns no records, the **Allow Claude Code metrics logging** setting may be off. Ask an Admin or Owner to check it on the Console page titled [**Data privacy** or **Data controls**](https://platform.claude.com/data-controls/privacy).

> [!WARNING]
>
> If your organization uses Zero Data Retention, check [how metrics logging affects it](https://platform.claude.com/docs/en/manage-claude/api-and-data-retention#what-zdr-covers) before you turn on this setting.

If the setting is off, turn it on and allow two days for Claude Code to start reporting usage.

If the setting is on and you see no data, look for these telemetry opt-out variables in your [managed settings](/docs/en/managed-settings#turn-telemetry-off-for-your-organization), and have your developers check their [environment and settings files](/docs/en/env-vars):

* `DISABLE_TELEMETRY`
* `DO_NOT_TRACK`
* `CLAUDE_CODE_DISABLE_NONESSENTIAL_TRAFFIC`

Opting out stops a session from reporting usage. If you find one of these variables and want those sessions to report usage, unset it.
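
Developers could run a short script like this one to find where a variable is set. It's a sketch that assumes settings files are JSON with variables under an `env` key, and the two paths checked are assumed defaults; add your managed settings path as needed. The function name is hypothetical, and it flags a variable whenever it's present, whatever its value.

```python
import json
import os
from collections.abc import Mapping
from pathlib import Path

OPT_OUT_VARS = ("DISABLE_TELEMETRY", "DO_NOT_TRACK", "CLAUDE_CODE_DISABLE_NONESSENTIAL_TRAFFIC")


def find_opt_outs(environ: Mapping[str, str], settings_paths: list[Path]) -> list[tuple[str, str]]:
    """Return (location, variable) pairs for every opt-out variable found."""
    found = [("environment", name) for name in OPT_OUT_VARS if name in environ]
    for path in settings_paths:
        if path.is_file():
            # Assumption: variables live under a top-level "env" key.
            env = json.loads(path.read_text(encoding="utf-8")).get("env", {})
            found += [(str(path), name) for name in OPT_OUT_VARS if name in env]
    return found


if __name__ == "__main__":
    # Assumed user-level and project-level settings locations.
    paths = [Path.home() / ".claude" / "settings.json", Path(".claude") / "settings.json"]
    for location, name in find_opt_outs(os.environ, paths):
        print(f"{name} is set in {location}")
```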

## Related resources

* [Monitoring with OpenTelemetry](/docs/en/monitoring-usage): export real-time metrics and events to your observability stack
* [Manage costs effectively](/docs/en/costs): set spend limits and optimize token usage