# Authentication
Source: https://code.claude.com/docs/en/authentication

Log in to Claude Code and configure authentication for individuals, teams, and organizations.

Claude Code supports multiple authentication methods depending on your setup. Individual users can log in with a claude.ai account, while teams can use Claude for Teams or Enterprise, the Claude Console, or a cloud provider like Amazon Bedrock, Google Cloud's Agent Platform, or Microsoft Foundry.

## Log in to Claude Code

After [installing Claude Code](/docs/en/setup#install-claude-code), run `claude` in your terminal. On first launch, Claude Code opens a browser window for you to log in. It can skip the login prompt in cases such as these:

* **API key**: you've set the `ANTHROPIC_API_KEY` environment variable and you approve the key when Claude Code asks whether to use it.
* **Earlier sign-in**: you ran [`claude auth login`](/docs/en/cli-reference#cli-commands) in your shell before your first session, or you rebuilt a dev container that keeps your credentials in a [volume](/docs/en/devcontainer#persist-authentication-and-settings-across-rebuilds). If you see the login prompt anyway, [check what can cause it](#login-prompt-still-appears-after-an-earlier-sign-in).

If the browser doesn't open automatically, press `c` to copy the login URL to your clipboard, then paste it into your browser.

If your browser shows a login code instead of redirecting back after you sign in, paste it into the terminal at the `Paste code here if prompted` prompt.

When login completes, the terminal shows `Login successful` and prompts you to press `Enter` to continue.

You can authenticate with any of these account types:

* **Claude Pro, Max, or Ultra subscription**: log in with your claude.ai account. Subscribe at [claude.com/pricing](https://claude.com/pricing?utm_source=claude_code\&utm_medium=docs\&utm_content=authentication_pro_max).
* **Claude for Teams or Enterprise**: log in with the claude.ai account your team admin invited you to.
* **Claude Console**: log in with your [Console credentials](#claude-console-authentication). You can sign in with or without [creating an API key](#sign-in-without-an-api-key).
* **Cloud providers**: if you use [Amazon Bedrock](/docs/en/amazon-bedrock), [Google Cloud's Agent Platform](/docs/en/google-vertex-ai), or [Microsoft Foundry](/docs/en/microsoft-foundry), set the required environment variables before running `claude`. You can also select **3rd-party platform** at the login prompt, which launches an interactive setup wizard for Bedrock and Agent Platform.
* **Cloud gateway**: if your organization runs a self-hosted [Claude apps gateway](/docs/en/claude-apps-gateway), sign in with corporate SSO through `/login` or [from VS Code](/docs/en/vs-code#sign-in-to-a-claude-apps-gateway).
* **Enterprise Admin Console**: if an Owner [turned on this sign-in](https://claude.com/docs/third-party/claude-desktop/admin-console-claude-code#turn-on-sign-in-from-claude-code) for your organization's provider or gateway, run `claude auth login` in your shell and select your organization in the browser. To confirm, look for `Signed in to the organization` in the terminal. For the Claude Code version you need, see [Before you start](https://claude.com/docs/third-party/claude-desktop/admin-console-claude-code#before-you-start).

Admins can direct which login method developers use and require claude.ai logins to belong to a specific organization; see [Restrict login to your organization](#restrict-login-to-your-organization).

To log out and re-authenticate, type `/logout` at the Claude Code prompt. Logging out also resets your first-launch setup state, so the next time you run `claude` it walks you through login and setup again.

If you're having trouble logging in, see [authentication troubleshooting](/docs/en/troubleshoot-install#login-and-authentication).

### Login prompt still appears after an earlier sign-in

If you signed in earlier and first-launch setup shows the login prompt instead of [skipping it](#log-in-to-claude-code), check for causes such as these:

* **Expired sign-in**: your earlier sign-in expired and Claude Code can't refresh it. Log in again at the prompt.
* **Login restricted to an organization**: an administrator set [`forceLoginOrgUUID`](/docs/en/settings-reference#forceloginorguuid) in managed settings to [require logins from specific organizations](#restrict-login-to-your-organization). The prompt appears whether or not your account belongs to one of them. Log in with an account in a required organization. If you don't have one, ask your administrator to add you.
* **Required login method**: your sign-in isn't the kind that [`forceLoginMethod`](/docs/en/settings-reference#forceloginmethod) in a settings file requires. With `"claudeai"`, an API key from an earlier Claude Console login doesn't count as an existing sign-in. With `"console"`, a claude.ai account doesn't. Log in with the kind of account that setting names.
* **Older version**: before v2.1.290, the prompt appeared during setup whether or not you were signed in. [Update Claude Code](/docs/en/setup#update-claude-code) to skip it.
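
To rule out the version cause, you can compare your installed version with v2.1.290. This minimal sketch assumes that `claude --version` prints the version number as its first word. The function names `version_at_least` and `check_prompt_skip` are hypothetical.

```bash
# Hypothetical helper: succeeds when dotted version $1 is at least version $2.
version_at_least() {
  awk -v have="$1" -v need="$2" 'BEGIN {
    split(have, h, "."); split(need, n, ".")
    for (i = 1; i <= 3; i++) {
      if (h[i] + 0 > n[i] + 0) exit 0
      if (h[i] + 0 < n[i] + 0) exit 1
    }
    exit 0
  }'
}

# Hypothetical helper: reports whether this version can skip the login prompt.
check_prompt_skip() {
  # Assumption: the first word of the first output line is the version number.
  installed=$(claude --version | awk 'NR == 1 { print $1 }')
  if version_at_least "$installed" 2.1.290; then
    echo "version ok"
  else
    echo "update needed"
  fi
}
```

The comparison is numeric, field by field, because a plain string comparison would rank `2.1.30` above `2.1.290`.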

### Log in with multiple accounts

To stay signed in to multiple accounts at once, such as work and personal accounts, give each account its own configuration directory. When you start `claude`, set the [`CLAUDE_CONFIG_DIR`](/docs/en/env-vars#variables) environment variable to the directory for the account you want to use. Each directory has its own settings, session history, and claude.ai login or API key. For example, in Bash or Zsh, add this alias to `~/.bashrc` or `~/.zshrc` so that `claude-work` uses your work account while `claude` keeps your personal one:

```bash theme={null}
alias claude-work='CLAUDE_CONFIG_DIR=~/.claude-work claude'
```

After you open a new terminal and run `claude-work` for the first time, Claude Code walks you through login and setup for the new directory. Separate directories don't isolate Claude Console sign-ins made [without an API key](#sign-in-without-an-api-key), because Claude Code stores that kind of sign-in outside the configuration directory.
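
If you use more than two accounts, one function can replace several aliases. In this minimal sketch, the `claude_as` name and the `~/.claude-<account>` directory pattern are assumptions for illustration.

```bash
# Hypothetical helper: run Claude Code with a per-account configuration directory.
# The parentheses run the body in a subshell, so the variable doesn't leak
# into your interactive shell.
claude_as() (
  account=$1
  shift
  # Assumption: each account lives in ~/.claude-<account>.
  export CLAUDE_CONFIG_DIR="$HOME/.claude-$account"
  claude "$@"
)
```

With this function, `claude_as work` uses the same directory as the `claude-work` alias, and any further arguments pass through to `claude`.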

## Set up team authentication

For teams and organizations, you can configure Claude Code access in one of these ways:

* [Claude for Teams or Enterprise](#claude-for-teams-or-enterprise), recommended for most teams
* [Claude Console](#claude-console-authentication)
* [Claude apps gateway](/docs/en/claude-apps-gateway), a self-hosted gateway that signs developers in with your IdP and routes inference to the cloud provider you configure
* [Amazon Bedrock](/docs/en/amazon-bedrock)
* [Google Cloud's Agent Platform](/docs/en/google-vertex-ai)
* [Microsoft Foundry](/docs/en/microsoft-foundry)

### Claude for Teams or Enterprise

[Claude for Teams](https://claude.com/pricing?utm_source=claude_code\&utm_medium=docs\&utm_content=authentication_teams#team-&-enterprise) and [Claude for Enterprise](https://anthropic.com/contact-sales?utm_source=claude_code\&utm_medium=docs\&utm_content=authentication_enterprise) provide the best experience for organizations using Claude Code. Team members get access to both Claude Code and Claude on the web with centralized billing and team management.

* **Claude for Teams**: self-service plan with collaboration features, admin tools, SSO, billing management, and [server-managed settings](/docs/en/server-managed-settings) for organization-wide Claude Code configuration. Best for smaller teams.
* **Claude for Enterprise**: adds domain capture, role-based permissions, and the compliance API. Best for larger organizations with security and compliance requirements.

**1. Subscribe**

Subscribe to [Claude for Teams](https://claude.com/pricing?utm_source=claude_code\&utm_medium=docs\&utm_content=authentication_teams_step#team-&-enterprise) or contact sales for [Claude for Enterprise](https://anthropic.com/contact-sales?utm_source=claude_code\&utm_medium=docs\&utm_content=authentication_enterprise_step).

**2. Invite team members**

Invite team members from the admin dashboard.

**3. Install and log in**

Team members install Claude Code and log in with their claude.ai accounts.

### Claude Console authentication

For organizations that prefer API-based billing, you can set up access through the Claude Console.

**1. Create or use a Console account**

Use your existing Claude Console account or create a new one.

**2. Add users**

You can add users through either method:

* Bulk invite users from the Console's Members page at [platform.claude.com/settings/members](https://platform.claude.com/settings/members): click **Invite to organization**
* [Set up SSO](https://support.claude.com/en/articles/13132885-setting-up-single-sign-on-sso)

**3. Assign roles**

When you invite users, assign one of these roles:

* **Claude Code** role: users can only create Claude Code API keys
* **Developer** role: users can create any kind of API key

**4. Users complete setup**

Each invited user needs to:

* Accept the Console invite
* [Check system requirements](/docs/en/setup#system-requirements)
* [Install Claude Code](/docs/en/setup#install-claude-code)
* Log in with Console account credentials

#### Sign in without an API key

You can sign in to your Console account without creating an API key, even when your organization doesn't let developers create them. This requires Claude Code v2.1.242 or later. Choose the Anthropic Console account at the `/login` prompt, and Claude Code asks how you want to sign in. Both routes sign you in to Console in the browser. They differ in what Claude Code stores afterward:

* **Sign in with your Console account**, labeled `(recommended)`: Claude Code keeps the OAuth token from that sign-in and stores it as an [Anthropic profile](#anthropic-profiles-and-federation-credentials). It creates no API key.
* **Create an API key**, labeled `(legacy)`: Claude Code creates a Console API key for you and stores it with your other credentials.

Claude Code refreshes the profile's OAuth token automatically until the sign-in itself ends. After that, requests fail with an [expired profile login error](/docs/en/errors#anthropic-profile-login-expired) until you sign in again.

You won't see the keyless option in these cases:

* You run against a cloud provider, such as [Amazon Bedrock, Google Cloud's Agent Platform, or Microsoft Foundry](/docs/en/third-party-integrations) or [Claude Platform on AWS](/docs/en/claude-platform-on-aws)
* Any settings file sets [`forceLoginOrgUUID`](#restrict-login-to-your-organization), or sets `forceLoginMethod` to `"claudeai"`
* You sign in from the terminal, `forceLoginMethod` is `"console"`, and no settings file sets `forceLoginOrgUUID`. In this case, the option appears only when you retry from the error screen after a failed sign-in
* A managed settings source on your machine, such as the managed settings file, an MDM profile, or the cached server-managed settings, exists but Claude Code [can't read it](/docs/en/managed-settings#invalid-entries-in-managed-settings) and no other managed source supplies a policy

If your organization [turned off sign-ins without an API key](#turn-off-sign-ins-without-an-api-key), choose **Create an API key** at the `/login` prompt.

Unset `ANTHROPIC_API_KEY` before you sign in without a key.
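
To leave the variable set for other tools in the same terminal, you can unset it for Claude Code only. This is a minimal sketch, and the `claude_without_api_key` name is hypothetical.

```bash
# Hypothetical helper: start Claude Code without ANTHROPIC_API_KEY.
# The subshell confines the unset to this one launch.
claude_without_api_key() (
  unset ANTHROPIC_API_KEY
  claude "$@"
)
```

Run `claude_without_api_key`, then `/login`. If your shell profile exports the variable, later sessions can still pick it up, and it ranks above a profile in the [authentication precedence](#authentication-precedence) order.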

After you sign in without a key, you have a profile instead of a stored API key:

* **Which profile it writes**: Claude Code writes the profile named by `ANTHROPIC_PROFILE` if that variable is set, otherwise your active profile, otherwise `default`. If that profile is a federation profile, Claude Code refuses the sign-in instead of overwriting it.
* **What it signs you out of**: Claude Code signs you out of any claude.ai login stored on the machine.
* **How to undo it**: run `/logout`, which removes and revokes the credential this sign-in wrote.
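
The profile choice can be sketched as a short fallback chain. This models the rule as described and isn't Claude Code's own code. The `keyless_target_profile` function and its arguments are hypothetical, and you supply the active and federation profile names yourself.

```bash
# Hypothetical model of which profile a keyless sign-in writes.
# $1: active profile name (empty if none)
# Remaining arguments: names of federation profiles on the machine
keyless_target_profile() {
  active=$1
  shift
  # ANTHROPIC_PROFILE wins, then the active profile, then "default".
  target=${ANTHROPIC_PROFILE:-${active:-default}}
  for federated in "$@"; do
    if [ "$target" = "$federated" ]; then
      # A federation profile is never overwritten.
      echo "refused: $target is a federation profile" >&2
      return 1
    fi
  done
  echo "$target"
}
```

If your active profile is a federation profile, this rule suggests setting `ANTHROPIC_PROFILE` to a different name before you sign in.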

Everything else about profiles applies to this sign-in, including where it ranks against your other credentials, the `Profile` row you get in `/status`, and the features that need a claude.ai login. See [Anthropic profiles and federation credentials](#anthropic-profiles-and-federation-credentials).

#### Turn off sign-ins without an API key

You can make developers use an API key when they sign in to Claude Code with Console. On your Claude Console organization's [Security](https://platform.claude.com/settings/security) page, turn off **Allow signing in to apps without an API key**. You need the [Admin role](https://platform.claude.com/docs/en/manage-claude/admin-api#organization-roles-and-permissions) in that organization.

Before you turn it off, prepare the people it affects:

* **Developers who sign in to Claude Code with Console**: on the Security page, check that the **Allow creating new API keys** setting is on. Give each developer a [role that can create API keys](#claude-console-authentication). Developers need both to keep signing in to your Console organization.
* **Users of other apps**: they won't be able to use [`ant auth login`](https://platform.claude.com/docs/en/cli-sdks-libraries/cli/authentication) or sign in to Claude Desktop with a Console account. Have them [use an API key with `ant`](https://platform.claude.com/docs/en/cli-sdks-libraries/cli/authentication#api-key) and [set up Claude Desktop with an API key](https://claude.com/docs/third-party/claude-desktop/claude-api).

After you turn it off:

* **New sign-ins**: developers choose **Create an API key** at the `/login` prompt, or the option that creates an API key in VS Code. If they choose **Sign in with your Console account** instead, the sign-in fails. They may see `This organization doesn't allow signing in without an API key. Use an API key, or ask an admin.`
* **Existing sign-ins [without an API key](#sign-in-without-an-api-key)**: most end within eight hours, but some last longer. To move a developer to an API key sooner, have them log out with `/logout`, or with `ant auth logout` if `ant auth login` created the sign-in. Then they run `/login` and choose **Create an API key**.

#### Stop offering the keyless sign-in on managed machines

To stop Claude Code from offering the [keyless sign-in](#sign-in-without-an-api-key), use your device management tooling to deploy [`forceLoginOrgUUID`](/docs/en/settings-reference#forceloginorguuid) in [managed settings](/docs/en/managed-settings) to each developer's machine. Set it to your [Console organization ID](https://platform.claude.com/settings/organization). Before you deploy it, make sure each developer has a [role that can create API keys](#claude-console-authentication), because after deployment a developer without that role can't sign in to Console at `/login`.
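
As a minimal sketch, a deployment script could generate the managed settings content from the organization ID. The `console_policy` name is hypothetical, the ID is a placeholder, and the sketch assumes a single ID is written as a JSON string.

```bash
# Hypothetical helper: print managed settings JSON for one Console organization.
# Assumption: a single organization ID is written as a string value.
console_policy() {
  cat <<EOF
{
  "forceLoginOrgUUID": "$1"
}
EOF
}

# Placeholder ID: replace it with your Console organization ID.
console_policy "xxxxxxxx-xxxx-xxxx-xxxx-xxxxxxxxxxxx"
```

If you already deploy other managed settings, merge this key into that policy instead of replacing it.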

With only `forceLoginMethod` set to `"console"`, developers can retry a failed sign-in and choose the keyless option. Once `forceLoginOrgUUID` is deployed, the login screen drops that option, but developers can still use an [Anthropic profile](#anthropic-profiles-and-federation-credentials) they have or create with [`ant auth login`](https://platform.claude.com/docs/en/cli-sdks-libraries/cli/authentication). After you deploy it, handle these credentials and logins on each machine:

* **Keyless sign-ins**: to move a developer to an API key, have them log out and then log in to Console again, which creates the key. For a keyless sign-in, they run `claude auth logout` in their shell. For an `ant auth login` profile, they run `ant auth logout`. They need to log out first, because Claude Code refuses the session if a profile and an API key are both on the machine.
* **Environment and helper credentials**: Claude Code refuses sessions that authenticate with `ANTHROPIC_API_KEY`, `ANTHROPIC_AUTH_TOKEN`, or `apiKeyHelper`, even when managed settings supply them. Remove those credentials, then have developers run `/login` to create a saved API key.
* **claude.ai logins**: Claude Code [refuses a login](#restrict-login-to-your-organization) to an organization you haven't listed, including a login already in use on the machine. To keep such a login, add its organization ID to a `forceLoginOrgUUID` array.
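
To find environment and helper credentials before they block a session, you can scan the current environment and your settings files. This sketch prints names only, never values. The `find_blocked_credentials` name is hypothetical, and the file check is a plain text match rather than a JSON parse.

```bash
# Hypothetical helper: list credentials that a managed machine would refuse.
# Arguments: paths of the settings files to scan
find_blocked_credentials() {
  for name in ANTHROPIC_API_KEY ANTHROPIC_AUTH_TOKEN; do
    # printenv fails when the variable isn't exported; the value is discarded.
    if printenv "$name" >/dev/null; then
      echo "environment: $name"
    fi
  done
  for settings in "$@"; do
    [ -f "$settings" ] || continue
    for key in ANTHROPIC_API_KEY ANTHROPIC_AUTH_TOKEN apiKeyHelper; do
      # Assumption: a quoted key name in the file means the key is configured.
      if grep -q "\"$key\"" "$settings"; then
        echo "$settings: $key"
      fi
    done
  done
}
```

For example, `find_blocked_credentials ~/.claude/settings.json` checks your user settings. Pass your managed settings file too, because credentials supplied there are also refused.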

### Cloud provider authentication

To set up a team on [Amazon Bedrock](/docs/en/amazon-bedrock), [Google Cloud's Agent Platform](/docs/en/google-vertex-ai), or [Microsoft Foundry](/docs/en/microsoft-foundry), follow that provider's setup page. Then give your users the [environment variables](/docs/en/env-vars#variables) and instructions for generating cloud credentials, and have them [install Claude Code](/docs/en/setup#install-claude-code).
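
Each provider has its own selector variable. A minimal sketch of a snippet you could share with users follows. The `use_cloud_provider` name and its short provider labels are hypothetical, and it sets only the selector, not the region, project, or credential variables that each setup page lists.

```bash
# Hypothetical helper: select exactly one cloud provider for this shell.
use_cloud_provider() {
  case $1 in
    bedrock) selector=CLAUDE_CODE_USE_BEDROCK ;;
    vertex)  selector=CLAUDE_CODE_USE_VERTEX ;;
    foundry) selector=CLAUDE_CODE_USE_FOUNDRY ;;
    *)
      echo "usage: use_cloud_provider bedrock|vertex|foundry" >&2
      return 1
      ;;
  esac
  # Clear any earlier choice so only one selector stays set.
  unset CLAUDE_CODE_USE_BEDROCK CLAUDE_CODE_USE_VERTEX CLAUDE_CODE_USE_FOUNDRY
  export "$selector=1"
}
```

For example, run `use_cloud_provider bedrock`, set the remaining variables from the Amazon Bedrock page, then run `claude`.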

### Restrict login to your organization

To require that developers' claude.ai logins belong to a specific Anthropic organization, set [`forceLoginMethod`](/docs/en/settings-reference#forceloginmethod) and [`forceLoginOrgUUID`](/docs/en/settings-reference#forceloginorguuid) in [managed settings](/docs/en/managed-settings). Set `forceLoginOrgUUID` to your organization ID, shown in [claude.ai admin settings](https://claude.ai/admin-settings/organization) for Claude for Teams or Enterprise organizations. Claude Code reports an error for a claude.ai login to any other organization and exits at startup if the claude.ai credential in use belongs to an organization that isn't listed.

If you set `forceLoginOrgUUID` to a single Console organization ID, Claude Code pre-selects that organization on the Claude Console sign-in page. Find the ID at [platform.claude.com/settings/organization](https://platform.claude.com/settings/organization).

> [!NOTE]
>
> At startup, Claude Code doesn't check which organization a saved Console credential belongs to. Don't rely on `forceLoginOrgUUID` to restrict the organization for Console logins. A developer already logged in to Console stays logged in after you deploy `forceLoginMethod` or `forceLoginOrgUUID`. However, a saved Console API key can be blocked on a machine that also requires the [gateway](/docs/en/claude-apps-gateway) sign-in or in a session that selects a cloud provider.

If you set `forceLoginOrgUUID` in any settings file, Claude Code stops offering the [keyless Console sign-in](#sign-in-without-an-api-key) in the sessions that file applies to. To direct developers to claude.ai sign-in instead, set `forceLoginMethod` to `"claudeai"`.

On Claude Code v2.1.212 or later, every login path listed in this section applies `forceLoginMethod`. On the terminal's interactive login screen, which you reach through `/login` or first-run onboarding, a `claudeai` or `console` value pre-selects that method. Don't rely on either value to block other logins on that screen.

The paths differ on `forceLoginOrgUUID`:

* **Terminal, [VS Code extension](/docs/en/vs-code), and Agent SDK logins**: verify `forceLoginOrgUUID` for claude.ai account logins.
* **`claude setup-token` and `/install-github-app`**: enforce only `forceLoginMethod`, so they can mint a token in a different organization.
* **[Gateway](/docs/en/claude-apps-gateway) sign-in**: `forceLoginMethod: "gateway"` selects this path rather than restricting it. The sign-in doesn't authenticate against an Anthropic organization, so `forceLoginOrgUUID` doesn't apply. Use your gateway identity provider to restrict access.

Deploy `forceLoginMethod` and `forceLoginOrgUUID` through your device management tooling. A developer receives [server-managed settings](/docs/en/server-managed-settings) only after authenticating into your organization, so you can't redirect a first login with those settings. If you also distribute server-managed settings from claude.ai, set both keys there too until every client runs v2.1.299 or later. For where to set the keys afterward, and which source's value applies, see [Which managed source supplies login keys](/docs/en/managed-settings#which-managed-source-supplies-login-keys).

In a [gateway](/docs/en/claude-apps-gateway) deployment, also keep `forceLoginMethod` and `forceLoginOrgUUID` out of the [settings the gateway serves](/docs/en/claude-apps-gateway-config#managed).

`forceLoginMethod` and `forceLoginOrgUUID` also decide whether a session that doesn't use a login credential can start. See [`forceLoginOrgUUID`](/docs/en/settings-reference#forceloginorguuid) in the settings reference for the full behavior.

* **Sessions that authenticate with `ANTHROPIC_API_KEY`, `ANTHROPIC_AUTH_TOKEN`, or `apiKeyHelper`**: blocked at startup. Under `forceLoginOrgUUID`, Claude Code can't verify organization membership for an environment credential. Under `forceLoginMethod`, the credential would stand in for the required sign-in.
* **Cloud provider sessions such as Amazon Bedrock**: blocked only while an `ANTHROPIC_API_KEY`, `ANTHROPIC_AUTH_TOKEN`, or `apiKeyHelper` credential, or an API key saved by an earlier Claude Console login, is still present on the machine. Remove that credential and the session starts. These sessions authenticate against your cloud provider, whose access policies govern them.
* **[Anthropic profile or federation credentials](#anthropic-profiles-and-federation-credentials)**: not blocked unless an `ANTHROPIC_API_KEY`, `ANTHROPIC_AUTH_TOKEN`, or `apiKeyHelper` credential, or an API key saved by an earlier Claude Console login, is also present on the machine. The keys don't check which organization the profile belongs to.
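
These three cases reduce to a small decision table. The sketch below models only the rules in this list, assuming the login keys are deployed. The `startup_result` function and its argument values are hypothetical.

```bash
# Hypothetical model of the startup check for sessions without a login credential.
# $1: how the session authenticates: env, cloud, or profile
#     (env covers ANTHROPIC_API_KEY, ANTHROPIC_AUTH_TOKEN, and apiKeyHelper)
# $2: yes if one of those credentials, or a saved Console API key, is on the machine
startup_result() {
  case $1 in
    env)
      # Always blocked, whatever else is on the machine.
      echo blocked
      ;;
    cloud|profile)
      # Blocked only while a leftover key or token is present.
      if [ "$2" = yes ]; then echo blocked; else echo starts; fi
      ;;
    *)
      echo "unknown session type: $1" >&2
      return 1
      ;;
  esac
}
```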

### Restrict which API providers a machine may use

The [`allowedProviders`](/docs/en/settings-reference#allowedproviders) key in [managed settings](/docs/en/managed-settings) lists the services a managed machine may use to reach Claude, such as the Anthropic API, Amazon Bedrock, or an LLM gateway. It complements `forceLoginMethod` and `forceLoginOrgUUID`, which govern which account a session uses when it talks to Anthropic. It requires Claude Code v2.1.285 or later.

```json managed-settings.json theme={null}
{
  "forceLoginMethod": "claudeai",
  "forceLoginOrgUUID": ["xxxxxxxx-xxxx-xxxx-xxxx-xxxxxxxxxxxx"],
  "allowedProviders": ["anthropic", "bedrock"]
}
```

With this file, a session starts normally for a developer who is signed in to your claude.ai organization or configured for Amazon Bedrock. A session set up for any other provider is refused at startup, and a running session that switches to one is refused on its next request. For the message shown in each case, see [Managed settings don't allow this API provider](/docs/en/errors#managed-settings-dont-allow-this-api-provider).

* **Allow an LLM gateway or proxy**: list `"customEndpoint"` and set the gateway's URL in the managed `env` block of the same source. The [settings reference](/docs/en/settings-reference#allowedproviders) lists every value and says which endpoint variables need a managed `env` pin.
* **Deploy on managed machines**: put the list in the managed source that carries the rest of your policy. The entry's [Scope note](/docs/en/settings-reference#allowedproviders) says how a server-managed list combines with it.
* **Server-managed settings only**: a list you set only in [server-managed settings](/docs/en/server-managed-settings) reaches only sessions that fetch your organization's settings, so treat it as a convenience for machines you can't reach with device management, not as enforcement. [Platform availability](/docs/en/server-managed-settings#platform-availability) lists which sessions fetch them.
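
For the LLM gateway case, the provider list and the pinned URL sit in the same managed source. This minimal sketch assumes that `ANTHROPIC_BASE_URL` is the endpoint variable your gateway needs pinned, so confirm that in the settings reference. The `gateway_provider_policy` name and the URL are placeholders.

```bash
# Hypothetical helper: print managed settings JSON that allows only a custom endpoint.
# Assumption: ANTHROPIC_BASE_URL is the variable that needs the managed env pin.
gateway_provider_policy() {
  cat <<EOF
{
  "allowedProviders": ["customEndpoint"],
  "env": {
    "ANTHROPIC_BASE_URL": "$1"
  }
}
EOF
}

# Placeholder URL: replace it with your gateway's address.
gateway_provider_policy "https://llm-gateway.example.com"
```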

## Credential management

Claude Code securely manages your authentication credentials:

* **Storage location**:
  * On macOS, credentials are stored in the encrypted macOS Keychain. When the Keychain rejects the write, such as when it's locked in an SSH session, Claude Code stores your login in `~/.claude/.credentials.json` with file mode `0600` instead, the same storage it uses on Linux. A Console login that creates an API key fails until the Keychain is writable. To move your login back into the Keychain, follow [the recovery steps](/docs/en/troubleshoot-install#not-logged-in-or-token-expired).
  * On Linux, credentials are stored in `~/.claude/.credentials.json` with file mode `0600`.
  * On Windows, credentials are stored in `%USERPROFILE%\.claude\.credentials.json` and inherit the access controls of your user profile directory, which restricts the file to your user account by default.
  * If you've set the `CLAUDE_CONFIG_DIR` environment variable, Claude Code keeps the `.credentials.json` file under that directory instead, including the file the macOS fallback writes. It also keys the macOS Keychain entry to that directory, so a session with a different `CLAUDE_CONFIG_DIR` reads a different entry.
  * Claude Code manages `.credentials.json` through `/login` and `/logout`. To route requests through a custom API endpoint, set the [`ANTHROPIC_BASE_URL`](/docs/en/env-vars) environment variable instead.
* **Supported authentication types**: claude.ai credentials, Claude API credentials, Microsoft Foundry Auth, Bedrock Auth, Vertex Auth, Anthropic profile and [Workload Identity Federation](https://platform.claude.com/docs/en/manage-claude/workload-identity-federation) credentials, and [Claude apps gateway](/docs/en/claude-apps-gateway) session tokens.
* **Custom credential scripts**: configure the [`apiKeyHelper`](/docs/en/settings-reference#apikeyhelper) setting to run a shell script that returns an API key.
* **Refresh intervals**: see [`apiKeyHelper`](/docs/en/settings-reference#apikeyhelper) for the cases in which Claude Code re-runs the helper.
* **Slow helper notice**: if `apiKeyHelper` takes longer than 10 seconds to return a key, Claude Code displays a warning notice in the prompt bar showing the elapsed time. If you see this notice regularly, check whether your credential script can be optimized.
* **Helper failures**: when the script exits with an error, times out, or prints nothing, requests fail with [`Your apiKeyHelper script is failing`](/docs/en/errors#your-apikeyhelper-script-is-failing) within three attempts.
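
On Linux, or on macOS after the Keychain fallback, you can locate the credentials file and confirm its mode without reading it. This is a minimal sketch of the storage rules above, and both function names are hypothetical.

```bash
# Hypothetical helper: CLAUDE_CONFIG_DIR overrides the default ~/.claude directory.
credentials_path() {
  echo "${CLAUDE_CONFIG_DIR:-$HOME/.claude}/.credentials.json"
}

# Hypothetical helper: check the file mode without printing the file's contents.
check_credentials_mode() {
  file=$(credentials_path)
  if [ ! -f "$file" ]; then
    echo "no credentials file"
  elif [ -n "$(find "$file" -perm 600)" ]; then
    # find prints the path only when the mode is exactly 0600.
    echo "mode ok"
  else
    echo "unexpected mode"
  fi
}
```

On macOS, a missing file doesn't mean you're logged out, because the login normally lives in the Keychain.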

`apiKeyHelper`, `ANTHROPIC_API_KEY`, and `ANTHROPIC_AUTH_TOKEN` apply to the CLI and the surfaces that wrap it, including the VS Code extension, the Agent SDK, and GitHub Actions. Claude Desktop and cloud sessions do not call `apiKeyHelper` or read these environment variables: they use OAuth, except desktop sessions running a [third-party inference configuration](/docs/en/llm-gateway-connect#desktop-app), which authenticate with that configuration's credential.
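
An `apiKeyHelper` script should print the key quickly and fail clearly when it has none. This minimal sketch writes such a script. Reading the key from a file stands in for a call to your secret store, and `install_key_helper`, `MY_KEY_FILE`, and the default key path are hypothetical.

```bash
# Hypothetical helper: write an apiKeyHelper script to the path in $1.
install_key_helper() {
  cat > "$1" <<'EOF'
#!/bin/sh
# Assumption: the key is in a file. Replace this line with your vault lookup.
key=$(cat "${MY_KEY_FILE:-$HOME/.secrets/anthropic-key}") || exit 1
if [ -z "$key" ]; then
  # Send diagnostics to stderr so stdout carries only the key.
  echo "key file is empty" >&2
  exit 1
fi
printf '%s\n' "$key"
EOF
  # Only the owner can read, change, or run the script.
  chmod 700 "$1"
}
```

After you write the script, set `apiKeyHelper` in your settings to its path.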

### Check when a stored login ends

To see when the claude.ai login you're using ends, run `claude auth status --text` in your shell. In Claude Code v2.1.318 or later, look for a line that starts with `Sign-in`:

```text theme={null}
Sign-in ends: between 2026-11-20 and 2026-11-23 (2026-11-23T17:04:11.000Z)
```

Before the earlier date, sign in again in the browser with `/login` or `claude auth login`. Using Claude Code doesn't extend the login. If the line says `any day now` or `may have ended`, sign in now. The line is absent for other credentials or when no date is known.

When the later date is less than 10 days away, a `claude -p` run with text output prints a message starting with `Warning: this sign-in` on stderr. Treat it as a reminder to sign in again before the earlier date.
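
For unattended machines, a script can pull the earlier date out of the status output. This minimal sketch assumes the `Sign-in` line keeps the wording shown above, which may change between versions. The `sign_in_advice` name is hypothetical.

```bash
# Hypothetical helper: turn the Sign-in status line into a next step.
sign_in_advice() {
  # The line is absent for other credentials or when no date is known.
  line=$(claude auth status --text | grep '^Sign-in' || true)
  case $line in
    '')
      echo "no end date reported"
      ;;
    *'any day now'*|*'may have ended'*)
      echo "sign in now"
      ;;
    *' between '*)
      # Assumption: the earlier date is the first word after "between".
      dates=${line#* between }
      echo "sign in again before ${dates%% *}"
      ;;
    *)
      echo "unrecognized line: $line"
      ;;
  esac
}
```

For the sample line above, the function prints `sign in again before 2026-11-20`.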

### Renew an expiring login

Starting on the earlier of your login's [two end dates](#check-when-a-stored-login-ends), Claude Code shows a warning with text such as `login expires in 3 days`.

Run `/login` to renew. The warning appears only when a claude.ai login is the active credential.

#### After the login expires

Once the stored login expires and can't be refreshed, run `/login` to sign in again. Until you sign in or [switch to Console billing](#switch-to-console-billing-after-your-login-expires), requests either fail or use another credential you saved:

* **No other credential**: model requests fail with [`Login reached its time limit` or `Login expired`](/docs/en/errors#login-expired).
* **Another credential**, such as an [`ant auth login` profile](#anthropic-profiles-and-federation-credentials): requests can use that credential instead, billed to its organization. On a Team or Enterprise plan, requests can fail with the same errors even with another credential saved.

You can check for an expired login before a request fails: [`/status`](/docs/en/commands) shows a `Login` row reading `Expired — log in again`.

[Renew your login](#renew-an-expiring-login) early if you run sessions unattended. If your claude.ai login expires, a [Remote Control](/docs/en/remote-control) session can stop working until you sign in again. A [background session in agent view](/docs/en/agent-view) stops making progress unless it can use another credential.

#### Switch to Console billing after your login expires

You can use Claude Console billing instead of signing in to claude.ai again. On a Team or Enterprise plan, ask your administrator first, because your organization may [restrict which credentials you use](#restrict-login-to-your-organization).

If you continue a conversation, its earlier messages go to your Console organization.

To switch to Console billing, set one of these environment variables in your terminal or CI job, then restart Claude Code there:

* **`ANTHROPIC_API_KEY`**: set it to a [Console key](https://platform.claude.com/settings/keys)
* **`ANTHROPIC_PROFILE`**: set it to a signed-in [profile](#anthropic-profiles-and-federation-credentials) such as `default`. If `/login` saved an [API key](#claude-console-authentication), Claude Code uses that key instead.
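
Both options can be sketched as small launchers that set the variable for one run. The function names are hypothetical, and the first one assumes you keep the Console key in a file so that it stays out of your shell history.

```bash
# Hypothetical launcher: bill to a Console key. $1 is the key file (an assumption).
claude_with_console_key() (
  ANTHROPIC_API_KEY=$(cat "$1") || exit 1
  export ANTHROPIC_API_KEY
  shift
  # A bearer token ranks above the API key, so clear it for this run.
  unset ANTHROPIC_AUTH_TOKEN
  claude "$@"
)

# Hypothetical launcher: bill to a signed-in profile named in $1.
claude_with_profile() (
  export ANTHROPIC_PROFILE="$1"
  shift
  # These variables rank above a profile, so clear them for this run.
  unset ANTHROPIC_AUTH_TOKEN ANTHROPIC_API_KEY CLAUDE_CODE_OAUTH_TOKEN
  claude "$@"
)
```

After you start a session, for example with `claude_with_profile default`, check `/status` to confirm which credential is active.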

### Authentication precedence

When multiple credentials are present, Claude Code uses the first one available in the list below. If your organization has you [sign in to its LLM gateway with your company account](/docs/en/llm-gateway-rollout#set-up-sign-in-with-company-accounts), that sign-in replaces items 2 through 7.

1. Cloud provider credentials, when `CLAUDE_CODE_USE_BEDROCK`, `CLAUDE_CODE_USE_VERTEX`, or `CLAUDE_CODE_USE_FOUNDRY` is set. See [third-party integrations](/docs/en/third-party-integrations) for setup.
2. `ANTHROPIC_AUTH_TOKEN` environment variable. Sent as the `Authorization: Bearer` header. Use this when routing through an [LLM gateway or proxy](/docs/en/llm-gateway) that authenticates with bearer tokens rather than Anthropic API keys.
3. `ANTHROPIC_API_KEY` environment variable. Sent as the `X-Api-Key` header. Use this for direct Anthropic API access with a key from the [Claude Console](https://platform.claude.com). In interactive mode, you are prompted once to approve or decline the key, and your choice is remembered. To change it later, use the "Use custom API key" toggle in `/config`. The toggle only appears while `ANTHROPIC_API_KEY` is set in your environment. In non-interactive mode (`-p`), the key is always used when present.
4. [`apiKeyHelper`](/docs/en/settings-reference#apikeyhelper) script output. Use this for dynamic or rotating credentials, such as short-lived tokens fetched from a vault.
5. `CLAUDE_CODE_OAUTH_TOKEN` environment variable. A long-lived OAuth token generated by [`claude setup-token`](#generate-a-long-lived-token). Use this for CI pipelines and scripts where browser login isn't available. If you run `/login` while the variable is set, Claude Code switches the current session to the new login. To keep that login in new sessions, remove the variable from your shell profile and from [settings files that can set it](/docs/en/settings-reference#variables-claude-code-ignores-in-env), such as your user settings.
6. Anthropic profile and federation credentials, the credentials that the `ant` CLI and Workload Identity Federation use. A profile that `ant auth login` wrote ranks here only when you name it in `ANTHROPIC_PROFILE`; otherwise it ranks below `/login`. See [Anthropic profiles and federation credentials](#anthropic-profiles-and-federation-credentials).
7. Subscription OAuth credentials from `/login`. This is the default for Claude Pro, Max, Ultra, Team, and Enterprise users.
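
The order above can be sketched as a first-match chain. This is a simplified model, not Claude Code's implementation. It assumes no gateway sign-in and that any `ANTHROPIC_API_KEY` is approved. The `active_credential` function, its arguments, and its output labels are hypothetical.

```bash
# Hypothetical model of the precedence list. Assumes no gateway sign-in.
# $1: yes if apiKeyHelper is configured
# $2: profile on the machine: federation, ant (from ant auth login), or none
# $3: yes if /login stored subscription credentials
active_credential() {
  cloud="${CLAUDE_CODE_USE_BEDROCK:-}${CLAUDE_CODE_USE_VERTEX:-}${CLAUDE_CODE_USE_FOUNDRY:-}"
  if [ -n "$cloud" ]; then
    echo cloud-provider                 # item 1
  elif [ -n "${ANTHROPIC_AUTH_TOKEN:-}" ]; then
    echo auth-token                     # item 2
  elif [ -n "${ANTHROPIC_API_KEY:-}" ]; then
    echo api-key                        # item 3, assuming the key is approved
  elif [ "$1" = yes ]; then
    echo api-key-helper                 # item 4
  elif [ -n "${CLAUDE_CODE_OAUTH_TOKEN:-}" ]; then
    echo oauth-token                    # item 5
  elif [ "$2" = federation ]; then
    echo profile                        # item 6
  elif [ "$2" = ant ] && [ -n "${ANTHROPIC_PROFILE:-}" ]; then
    echo profile                        # item 6, only when named explicitly
  elif [ "$3" = yes ]; then
    echo subscription-login             # item 7
  elif [ "$2" = ant ]; then
    echo profile                        # unnamed ant profile ranks below /login
  else
    echo none
  fi
}
```

For example, with none of these variables set, `active_credential no ant yes` prints `subscription-login`. Setting `ANTHROPIC_PROFILE` changes the result to `profile`.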

While you're signed in to a [Claude apps gateway](/docs/en/claude-apps-gateway), model requests use the gateway token instead of the credentials in this list, even if `CLAUDE_CODE_USE_BEDROCK`, `CLAUDE_CODE_USE_VERTEX`, or `CLAUDE_CODE_USE_FOUNDRY` is set.

If your organization sets your provider or gateway in the Enterprise Admin Console and you [signed in to that organization](#log-in-to-claude-code), see [where your requests go](https://claude.com/docs/third-party/claude-desktop/admin-console-claude-code#how-console-settings-reach-claude-code) instead.

Your session uses only the gateway sign-in when all of these conditions are true:

* You start the session from a terminal or IDE
* Your machine's [managed settings](/docs/en/managed-settings) set [`forceLoginMethod`](/docs/en/settings-reference#forceloginmethod) to `"gateway"` or set [`forceLoginGatewayUrl`](/docs/en/settings-reference#forcelogingatewayurl)
* You don't select a cloud provider through a variable such as `CLAUDE_CODE_USE_BEDROCK` or `CLAUDE_CODE_USE_VERTEX`

See [Administrator policy requires a Cloud gateway sign-in](/docs/en/errors#administrator-policy-requires-a-cloud-gateway-sign-in) for what you see when another credential is still on the machine. This behavior requires Claude Code v2.1.261 or later, or v2.1.265 or later on a machine that sets only `forceLoginGatewayUrl`.
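
The three conditions above can be sketched as a single check. `uses_gateway_only` is a hypothetical function that takes the two managed settings values and the selected cloud provider as arguments rather than reading them from disk or the environment.

```bash theme={null}
# Hypothetical check; succeeds only when all three conditions hold.
uses_gateway_only() {
  local surface="$1"       # where the session starts (made-up labels)
  local login_method="$2"  # value of forceLoginMethod, or empty
  local gateway_url="$3"   # value of forceLoginGatewayUrl, or empty
  local provider="$4"      # cloud provider selected through a variable such as
                           # CLAUDE_CODE_USE_BEDROCK or CLAUDE_CODE_USE_VERTEX, or empty

  # 1. The session starts from a terminal or IDE.
  case "$surface" in
    terminal | ide) ;;
    *) return 1 ;;
  esac

  # 2. Managed settings force the gateway through either key.
  [ "$login_method" = gateway ] || [ -n "$gateway_url" ] || return 1

  # 3. No cloud provider is selected.
  [ -z "$provider" ]
}

if uses_gateway_only terminal gateway "" ""; then
  echo "gateway sign-in only"
fi
```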

If you have an active Claude subscription but also have `ANTHROPIC_API_KEY` set in your environment, Claude Code uses the API key once you approve it. This can cause authentication failures if the key belongs to a disabled or expired organization.

Run `unset ANTHROPIC_API_KEY` to fall back to your subscription, and check `/status` to confirm which method is active. When a login and an API key are both configured, `/status` marks the credential that isn't in use.
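
If other tools in the same shell still need the key, one option is to unset it for a single command. This is a minimal sketch for macOS, Linux, and WSL; `without_api_key` is a hypothetical helper name.

```bash theme={null}
# Hypothetical helper: run a command without ANTHROPIC_API_KEY in its environment.
# The parentheses create a subshell, so the parent shell keeps the variable.
without_api_key() (
  unset ANTHROPIC_API_KEY
  "$@"
)

# Usage: start Claude Code this way, then run /status in the session.
#   without_api_key claude
```

The helper changes only the shell environment, so it has no effect on a key you set in a settings file.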

[Cloud sessions](/docs/en/claude-code-on-the-web) always use your subscription credentials. Setting `ANTHROPIC_API_KEY` or `ANTHROPIC_AUTH_TOKEN` in the cloud environment doesn't override them.

#### Anthropic profiles and federation credentials

A profile is a named [credential configuration file](https://platform.claude.com/docs/en/manage-claude/wif-reference#profile-configuration-file) in your [Anthropic configuration directory](https://platform.claude.com/docs/en/manage-claude/wif-reference#configuration-directory), by default `~/.config/anthropic` on macOS and Linux or `%APPDATA%\Anthropic` on Windows.

Claude Code uses profiles with these auth modes:

* **`oidc_federation`**: you set up the profile for [Workload Identity Federation (WIF)](https://platform.claude.com/docs/en/manage-claude/workload-identity-federation)
* **`user_oauth`**: you ran [`ant auth login`](https://platform.claude.com/docs/en/cli-sdks-libraries/cli/authentication) or [signed in to a Console account without an API key](#sign-in-without-an-api-key)

Claude Code doesn't read profiles or federation variables in [bare mode](/docs/en/headless#start-faster-with-bare-mode), in Claude Desktop, or in cloud sessions.

When Claude Code reads profiles or federation variables, it checks three sources in this order and stops at the first one that is set:

| Source | Set by | Rank against a claude.ai login |
| :- | :- | :- |
| Named profile | `ANTHROPIC_PROFILE` | Above, whichever auth mode the profile has |
| Federation variables | `ANTHROPIC_FEDERATION_RULE_ID` and `ANTHROPIC_ORGANIZATION_ID`, both set. To exchange your identity token, Claude Code also reads other [WIF variables](https://platform.claude.com/docs/en/manage-claude/wif-reference#environment-variables), such as `ANTHROPIC_IDENTITY_TOKEN_FILE` | Above |
| Active profile | The [`active_config` file](https://platform.claude.com/docs/en/manage-claude/wif-reference#active-profile) in your configuration directory, or a profile named `default` | Above when its auth mode is `oidc_federation`; below a claude.ai login that still works when its auth mode is `user_oauth`. For an expired login, see [After the login expires](#after-the-login-expires) |

If `/login` saved a [Claude Console](#claude-console-authentication) API key, Claude Code ranks that key above these sources. To remove it, [run `/logout`](/docs/en/troubleshoot-install#not-logged-in-or-token-expired).
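
The table above can be sketched as two steps: pick the first source that is set, then rank it against a claude.ai login that still works. Both function names are hypothetical, and the `configs/default.json` file name for the `default` profile is an assumption. The sketch leaves out a saved Console API key and an expired login.

```bash theme={null}
# Hypothetical: print the first source that is set, in the table's order.
pick_profile_source() {
  local config_dir="${1:-$HOME/.config/anthropic}"  # macOS and Linux default

  if [ -n "${ANTHROPIC_PROFILE:-}" ]; then
    echo named
  elif [ -n "${ANTHROPIC_FEDERATION_RULE_ID:-}" ] &&
    [ -n "${ANTHROPIC_ORGANIZATION_ID:-}" ]; then
    echo federation  # needs both variables
  elif [ -f "$config_dir/active_config" ] ||
    [ -f "$config_dir/configs/default.json" ]; then  # assumed file name
    echo active
  else
    echo none
  fi
}

# Hypothetical: rank a source against a claude.ai login that still works.
rank_vs_working_login() {
  local source="$1" auth_mode="${2:-}"
  case "$source:$auth_mode" in
    named:* | federation:* | active:oidc_federation) echo above ;;
    active:user_oauth) echo below ;;
    *) echo unknown ;;
  esac
}

rank_vs_working_login named user_oauth   # prints above
rank_vs_working_login active user_oauth  # prints below
```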

To confirm which source Claude Code chose, run `/status`. A `Profile` row names the source in place of the `Login method` row. When the profile is the credential in use, `Organization` and `Email` rows show its account.

#### Stop using an Anthropic profile or federation credentials

Features that need your claude.ai login, such as [claude.ai connectors](/docs/en/mcp#use-mcp-servers-from-claude-ai) and [`/schedule`](/docs/en/routines), aren't available while a [profile or federation variables](#anthropic-profiles-and-federation-credentials) supply your credential.

To use those features, switch to your claude.ai login:

1. Stop using the profile or federation variables that supply your credential:
   * **[Named profile or federation variables](#anthropic-profiles-and-federation-credentials)**: unset `ANTHROPIC_PROFILE` or either federation variable in the shell where you start Claude Code. Also remove that variable [wherever else you set it](/docs/en/env-vars#set-environment-variables), such as `~/.zshrc` or `~/.claude/settings.json`.
   * **[Active profile](#anthropic-profiles-and-federation-credentials), if you last signed in to it from Claude Code [with a Console account and no API key](#sign-in-without-an-api-key)**: run `/logout`
   * **Active profile, if you last signed in to it with [`ant auth login`](https://platform.claude.com/docs/en/cli-sdks-libraries/cli/authentication)**: run `ant auth logout` in your shell
   * **Any other active profile**: move the [profile's file](https://platform.claude.com/docs/en/manage-claude/wif-reference#file-layout) out of `configs/` in your [Anthropic configuration directory](https://platform.claude.com/docs/en/manage-claude/wif-reference#configuration-directory)
2. Restart Claude Code
3. Run `/login` to select your claude.ai account

If `/status` still shows a `Profile` row, repeat these steps for the remaining profile or federation variables.
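
The shell parts of step 1 might look like this sketch for macOS and Linux. The helper names `find_profile_vars` and `park_profile`, the `work.json` file name, and the backup directory are hypothetical. Check your own `configs/` directory for the real file name.

```bash theme={null}
# Clear the named profile and one federation variable (either one is enough).
unset ANTHROPIC_PROFILE ANTHROPIC_FEDERATION_RULE_ID

# Hypothetical helper: print file, line number, and line for each mention
# of the variables. It only reports matches; edit the files yourself.
find_profile_vars() {
  local file
  for file in "$@"; do
    if [ -f "$file" ]; then
      grep -HnE 'ANTHROPIC_(PROFILE|FEDERATION_RULE_ID|ORGANIZATION_ID)' "$file" || true
    fi
  done
}

# Hypothetical helper: move a profile's file out of configs/ without deleting it.
park_profile() {
  local config_dir="$1" file_name="$2" backup_dir="$3"
  mkdir -p "$backup_dir" && mv "$config_dir/configs/$file_name" "$backup_dir/"
}

find_profile_vars "$HOME/.zshrc" "$HOME/.claude/settings.json"

# Usage with a made-up file name and backup directory:
#   park_profile "$HOME/.config/anthropic" work.json "$HOME/anthropic-profile-backup"
```

Moving the file instead of deleting it lets you restore the profile later.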

### Generate a long-lived token

For CI pipelines, scripts, or other environments where interactive browser login isn't available, generate a one-year OAuth token with `claude setup-token`:

```bash theme={null}
claude setup-token
```

The command opens the same browser authorization flow as `/login` and prints the token to the terminal after you approve access. The command doesn't save the token anywhere, so copy it and set it as the `CLAUDE_CODE_OAUTH_TOKEN` environment variable wherever you want to authenticate:

> [tab] macOS, Linux, WSL
>
> ```bash theme={null}
> export CLAUDE_CODE_OAUTH_TOKEN=your-token
> ```

> [tab] Windows PowerShell
>
> ```powershell theme={null}
> $env:CLAUDE_CODE_OAUTH_TOKEN = "your-token"
> ```

> [tab] Windows CMD
>
> ```batch theme={null}
> set CLAUDE_CODE_OAUTH_TOKEN=your-token
> ```

This token authenticates with your claude.ai account and requires a plan that includes Claude Code, such as Pro, Max, Ultra, Team, or Enterprise. It can't establish [Remote Control](/docs/en/remote-control) sessions or fetch [claude.ai connectors](/docs/en/mcp#use-mcp-servers-from-claude-ai). MCP servers you configure locally still work.
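
`ANTHROPIC_API_KEY` ranks above this token, and `-p` runs always use the key when it's set, so a CI job may want to check both variables before it calls Claude Code. This is a minimal sketch that assumes your CI system injects the token as a secret. `check_ci_auth` is a hypothetical helper, and it doesn't look for other higher-ranked credentials such as an `apiKeyHelper`.

```bash theme={null}
# Hypothetical preflight check for a CI step.
# Assumption: the CI system exposes the token as an environment variable.
check_ci_auth() {
  if [ -z "${CLAUDE_CODE_OAUTH_TOKEN:-}" ]; then
    echo "CLAUDE_CODE_OAUTH_TOKEN is not set" >&2
    return 1
  fi
  # With -p, an API key in the environment would be used instead of the token.
  if [ -n "${ANTHROPIC_API_KEY:-}" ]; then
    echo "ANTHROPIC_API_KEY is set and takes precedence over the token" >&2
    return 1
  fi
}

# Usage with an example prompt:
#   check_ci_auth && claude -p "summarize this repository"
```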

[Bare mode](/docs/en/headless#start-faster-with-bare-mode) doesn't read `CLAUDE_CODE_OAUTH_TOKEN`. If your script passes `--bare`, authenticate with `ANTHROPIC_API_KEY` or an `apiKeyHelper` instead.
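
A script that sometimes passes `--bare` can work out which variable it needs from its arguments. `required_auth_var` is a hypothetical helper, and the sketch assumes you authenticate through environment variables rather than an `apiKeyHelper`.

```bash theme={null}
# Hypothetical helper: name the variable a run needs, given its arguments.
# Assumption: no apiKeyHelper is configured.
required_auth_var() {
  local arg
  for arg in "$@"; do
    if [ "$arg" = "--bare" ]; then
      echo ANTHROPIC_API_KEY  # bare mode doesn't read the OAuth token
      return 0
    fi
  done
  echo CLAUDE_CODE_OAUTH_TOKEN
}

required_auth_var --bare -p "hello"  # prints ANTHROPIC_API_KEY
required_auth_var -p "hello"         # prints CLAUDE_CODE_OAUTH_TOKEN
```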