# Auto mode classifier request charges
Source: https://code.claude.com/docs/en/auto-mode-classifier-billing

Resolve Claude Code's auto mode notice saying this session isn't eligible: what it means, why it appears, and what to do.

In [auto mode](/docs/en/permission-modes#eliminate-prompts-with-auto-mode), a classifier checks actions such as shell commands and network requests before they run. Wherever [server-side checks are on](/docs/en/permission-modes#server-side-classifier-review), the server performs most of those checks as part of the session's own model requests.

This notice means the server's checks aren't reaching your session, so Claude Code is making its own classifier requests instead:

```text theme={null}
We're changing auto mode to no longer charge for classifier requests in Claude Code. However, this session isn't eligible.
```

Auto mode keeps working, and those requests count toward your account's token usage as before, unless [the API has stopped accepting them](#stop-approval-prompts-behind-a-gateway).

The most common cause is an LLM gateway or proxy between Claude Code and the API. When Claude Code can identify the gateway, the notice names it. Press **Enter** to continue. If a gateway is the cause, see [Make the session eligible](#make-the-session-eligible) to keep the notice from appearing in new sessions.

## Respond to the notice

When you see the notice at the Claude Code prompt, Claude Code pauses the action it was about to check until you answer:

* **Press Enter to continue**: the paused action and the rest of the session use Claude Code's own classifier requests, billed as token usage as before, unless [the API has stopped accepting them](#stop-approval-prompts-behind-a-gateway). The notice doesn't appear again in that session. When the notice named a gateway, acknowledging it keeps it from reappearing on this machine for 24 hours.
* **Press Esc or Ctrl+C to cancel**: the paused action doesn't run and the current turn stops, with the session still in auto mode. The notice appears again before the next checked action.
* **Stop using auto mode**: after you answer, switch permission modes with `Shift+Tab`.
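
The notice has two separate scopes: the current session and the machine. This minimal sketch models when it appears, based only on the behavior described above. The `Machine` and `Session` classes and their methods are hypothetical and aren't part of Claude Code.

```python
from dataclasses import dataclass
from datetime import datetime, timedelta
from typing import Optional

# How long acknowledging a notice that named a gateway keeps it hidden.
GATEWAY_QUIET_PERIOD = timedelta(hours=24)


@dataclass
class Machine:
    """Hypothetical state shared by every session on one machine."""

    gateway_acknowledged_at: Optional[datetime] = None


@dataclass
class Session:
    """Hypothetical state for one session that isn't eligible."""

    machine: Machine
    acknowledged: bool = False

    def shows_notice(self, now: datetime) -> bool:
        if self.acknowledged:
            return False  # Enter hides it for the rest of this session.
        last = self.machine.gateway_acknowledged_at
        return last is None or now - last >= GATEWAY_QUIET_PERIOD

    def answer(self, key: str, now: datetime, names_gateway: bool) -> bool:
        """Return True if the paused action continues, False if canceled."""
        if key != "Enter":
            return False  # Esc or Ctrl+C records nothing.
        self.acknowledged = True
        if names_gateway:
            self.machine.gateway_acknowledged_at = now
        return True


machine = Machine()
start = datetime(2026, 6, 1, 9, 0)  # Arbitrary example time.
first = Session(machine)
first.answer("Esc", start, names_gateway=True)
print(first.shows_notice(start))  # True
first.answer("Enter", start, names_gateway=True)
print(Session(machine).shows_notice(start + timedelta(hours=23)))  # False
print(Session(machine).shows_notice(start + timedelta(hours=25)))  # True
```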

When the notice can't wait for an answer, as in [non-interactive mode](/docs/en/headless), your session continues in auto mode. On v2.1.337 or later, if [the API has stopped accepting Claude Code's own classifier requests](#stop-approval-prompts-behind-a-gateway), Claude Code can deny the actions auto mode would check.

With `-p`, look for the notice's text on stderr. In `stream-json` output, the notice is a `system` warning message, which Agent SDK applications can read from the message stream. After you acknowledge a notice naming a gateway, Claude Code can skip the notice's text on this machine for 24 hours.
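
To flag the notice in automated runs, you can scan the `stream-json` output for it. This minimal sketch reads one JSON object per line with a top-level `type` field. Because this page doesn't name the field that holds the notice's text, the sketch searches the whole message. The `eligibility_notices` function is hypothetical.

```python
import json
import sys
from typing import Iterable, Iterator

# A fragment of the notice that contains no punctuation to escape.
NOTICE_FRAGMENT = "no longer charge for classifier requests"


def eligibility_notices(lines: Iterable[str]) -> Iterator[dict]:
    """Hypothetical helper: yield system messages that contain the notice."""
    for line in lines:
        try:
            message = json.loads(line)
        except json.JSONDecodeError:
            continue  # Skip blank lines and anything that isn't JSON.
        if not isinstance(message, dict):
            continue
        # The message kind is in the top-level "type" field.
        if message.get("type") != "system":
            continue
        # Search the whole message, since the text field's name isn't given here.
        if NOTICE_FRAGMENT in json.dumps(message):
            yield message


print(len(list(eligibility_notices(sys.stdin))))
```

Pipe the stream into the script to count the matching messages. Finding no match doesn't prove the session is eligible, because the text can be skipped during the 24-hour window.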

## Stop approval prompts behind a gateway

When server-side checks aren't reaching your session and the API has stopped accepting Claude Code's fallback classifier requests, most actions that auto mode would check either need your approval or are denied. In a terminal, you see `Auto mode can't check actions in this session, so this one needs your approval`. On v2.1.337 or later, the VS Code panel and the Desktop Code tab also ask for approval.

On v2.1.337 or later, Claude Code denies an action instead of asking in `-p` runs, background sessions, [agent teammates' split panes](/docs/en/agent-teams#choose-a-display-mode), Desktop routines, and, by default, the Agent SDK. It also denies instead of asking if `autoMode.soft_deny` or `autoMode.hard_deny` rules come from managed settings or the `--settings` flag.
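
The choice between asking and denying depends on where the session runs and where its deny rules come from. This minimal sketch restates those rules for v2.1.337 or later, assuming the Agent SDK's default behavior. The function and all the string labels are hypothetical names for the cases above.

```python
from typing import AbstractSet

# Hypothetical labels for the places a session can run.
ASK_SURFACES = {"terminal", "vscode_panel", "desktop_code_tab"}
DENY_SURFACES = {
    "print_run",
    "background_session",
    "teammate_pane",
    "desktop_routine",
    "agent_sdk",  # Assumption: the Agent SDK's default behavior.
}
# Hypothetical labels for where soft_deny or hard_deny rules come from.
ENFORCED_RULE_SOURCES = {"managed_settings", "settings_flag"}


def unchecked_action_outcome(
    surface: str, deny_rule_sources: AbstractSet[str] = frozenset()
) -> str:
    """Return "ask" or "deny" for an action that auto mode can't check."""
    if surface not in ASK_SURFACES | DENY_SURFACES:
        raise ValueError(f"unknown surface: {surface}")
    if surface in DENY_SURFACES:
        return "deny"
    # Rules from these sources turn a prompt into a denial.
    if deny_rule_sources & ENFORCED_RULE_SOURCES:
        return "deny"
    return "ask"


print(unchecked_action_outcome("terminal"))  # ask
print(unchecked_action_outcome("print_run"))  # deny
print(unchecked_action_outcome("terminal", {"managed_settings"}))  # deny
```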

On v2.1.337 or later, follow these steps to stop the prompts or denials:

1. Have your gateway pass the server's checks through, as [Make the session eligible](#make-the-session-eligible) describes.
2. Remove `CLAUDE_CODE_AUTO_MODE_SERVER=0` if you set it, and remove `CLAUDE_CODE_DISABLE_EXPERIMENTAL_BETAS=1` if your gateway doesn't need it. Either variable can turn the server's checks off, and setting `CLAUDE_CODE_AUTO_MODE_SERVER=0` doesn't stop the prompts or denials.
3. Restart Claude Code. `/clear` isn't enough.
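
For step 2, a short script can report whether either variable is still set. This minimal sketch matches only the exact values named above, and the `blocking_settings` helper is hypothetical.

```python
import os
from typing import List, Mapping

# The two settings that can turn the server's checks off.
BLOCKERS = {
    "CLAUDE_CODE_AUTO_MODE_SERVER": "0",
    "CLAUDE_CODE_DISABLE_EXPERIMENTAL_BETAS": "1",
}


def blocking_settings(env: Mapping[str, str]) -> List[str]:
    """Hypothetical helper: list the blocking settings present in env."""
    return [
        f"{name}={value}"
        for name, value in BLOCKERS.items()
        if env.get(name) == value
    ]


for setting in blocking_settings(os.environ):
    print(f"Review before restarting Claude Code: {setting}")
```

Run it from the shell that launches Claude Code. It sees only that shell's environment, so check any settings files that define these variables separately.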

Pressing **Enter** at the classifier charge notice doesn't stop these prompts. If Claude Code offers to switch you to accept edits mode, keep in mind that the mode has no safety check.

## Make the session eligible

If a gateway keeps auto mode's server-side checks from reaching your sessions and you don't run the gateway yourself, send the requirements below to your company's admin or your gateway provider. Where [the upstream accepts the format that the gateway receives](/docs/en/llm-gateway-protocol#format-mismatch-with-the-upstream), Claude Code expects the gateway to pass requests and responses through unchanged, as the [gateway compatibility guide](/docs/en/llm-gateway-protocol#feature-pass-through) describes:

* **Requests**: to let the checks through, the gateway forwards both the `anthropic-beta` header and the `safeguards` body field unchanged, because [the two travel as a pair](/docs/en/llm-gateway-protocol#beta-header-and-body-field-pairs). On the [Amazon Bedrock InvokeModel format](/docs/en/llm-gateway-protocol#api-formats), it forwards the `anthropic_beta` body field in place of the header.
* **Responses**: the gateway returns responses and streaming events without dropping fields or rewriting tool-use IDs. To let the checks' results through, it keeps the `safeguard_results` field.
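
One way to test a gateway against these requirements is to capture traffic on both sides of it and compare the fields named above. This minimal sketch assumes you already have the captured headers and parsed JSON bodies. The helper functions and sample values are hypothetical, and the sketch doesn't assume where `safeguard_results` sits in a response or what it contains.

```python
from typing import Any, Iterator, List, Mapping, Optional


def header(headers: Mapping[str, str], name: str) -> Optional[str]:
    """Look up a header by lowercase name, since names are case-insensitive."""
    return {key.lower(): value for key, value in headers.items()}.get(name)


def walk(value: Any) -> Iterator[dict]:
    """Yield every JSON object nested anywhere inside value."""
    if isinstance(value, dict):
        yield value
        for child in value.values():
            yield from walk(child)
    elif isinstance(value, list):
        for child in value:
            yield from walk(child)


def request_problems(
    sent_headers: Mapping[str, str],
    sent_body: dict,
    forwarded_headers: Mapping[str, str],
    forwarded_body: dict,
    bedrock: bool = False,
) -> List[str]:
    """Hypothetical check: list request fields the gateway changed or dropped."""
    problems = []
    # Bedrock InvokeModel carries the beta values in the body, not a header.
    body_fields = ["safeguards"] + (["anthropic_beta"] if bedrock else [])
    name = "anthropic-beta"
    if not bedrock and header(sent_headers, name) != header(forwarded_headers, name):
        problems.append(name)
    for field in body_fields:
        if sent_body.get(field) != forwarded_body.get(field):
            problems.append(field)
    return problems


def response_problems(upstream: Any, returned: Any) -> List[str]:
    """Hypothetical check: compare a response, or a list of stream events."""

    def results(payload: Any) -> list:
        key = "safeguard_results"
        return [obj[key] for obj in walk(payload) if key in obj]

    def tool_ids(payload: Any) -> list:
        # Assumption: tool-use blocks have type "tool_use" and an "id" field.
        return [o.get("id") for o in walk(payload) if o.get("type") == "tool_use"]

    problems = []
    if results(upstream) != results(returned):
        problems.append("safeguard_results")
    if tool_ids(upstream) != tool_ids(returned):
        problems.append("tool-use IDs")
    return problems


# Made-up capture from a gateway that drops body fields it doesn't recognize.
print(
    request_problems(
        {"anthropic-beta": "example-beta"},
        {"model": "example-model", "safeguards": {"example": True}},
        {"Anthropic-Beta": "example-beta"},
        {"model": "example-model"},
    )
)  # ['safeguards']
```

An empty result means only that these specific fields survived. The gateway still needs to pass every other field through unchanged.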

Once your gateway does this, remove [`CLAUDE_CODE_AUTO_MODE_SERVER=0`](/docs/en/env-vars) if you set it. New sessions then use the server's checks again. `CLAUDE_CODE_AUTO_MODE_SERVER` is a temporary setting and may be removed in a later release.

Before [February 16, 2027](#when-the-fallback-ends), if you set `CLAUDE_CODE_DISABLE_EXPERIMENTAL_BETAS=1` and leave `CLAUDE_CODE_AUTO_MODE_SERVER` unset, you turn the server's checks off, except as [Disable pre-release capabilities](/docs/en/llm-gateway-protocol#disable-pre-release-capabilities) describes.

### When Claude Code's own classifier requests end

From February 16, 2027, at 18:00 UTC, Claude Code v2.1.345 or later no longer sends its own classifier requests on any provider if you set `CLAUDE_CODE_AUTO_MODE_SERVER=0`. Outside [cloud sessions](/docs/en/claude-code-on-the-web), Claude Code also ignores the `0` value from that date and asks the server to check each action that needs a check. To avoid those checks for most actions, use [Manual or Accept edits mode](/docs/en/permission-modes#switch-permission-modes).

On the Anthropic API, directly or through `ANTHROPIC_BASE_URL`, the server's checks also stay on from February 16, 2027, even if you set `CLAUDE_CODE_DISABLE_EXPERIMENTAL_BETAS=1`. Behind a gateway, [approval prompts](#stop-approval-prompts-behind-a-gateway) or denials can already replace Claude Code's own classifier requests, whatever `CLAUDE_CODE_AUTO_MODE_SERVER` is set to.
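
The two variables stop turning the checks off under different conditions. This minimal sketch lists which of your settings no longer do so at a given time. It applies 18:00 UTC and v2.1.345 only to `CLAUDE_CODE_AUTO_MODE_SERVER=0`, because this page gives only the date for `CLAUDE_CODE_DISABLE_EXPERIMENTAL_BETAS=1`. The function and its parameters are hypothetical.

```python
from datetime import datetime, timezone
from typing import List, Mapping, Tuple

CUTOFF = datetime(2027, 2, 16, 18, 0, tzinfo=timezone.utc)
MIN_VERSION = (2, 1, 345)
SERVER = "CLAUDE_CODE_AUTO_MODE_SERVER"
BETAS = "CLAUDE_CODE_DISABLE_EXPERIMENTAL_BETAS"


def settings_without_effect(
    now: datetime,
    version: Tuple[int, int, int],
    env: Mapping[str, str],
    cloud_session: bool,
    anthropic_api: bool,
) -> List[str]:
    """Hypothetical helper: list settings that no longer turn the checks off."""
    names = []
    if (
        env.get(SERVER) == "0"
        and not cloud_session
        and now >= CUTOFF
        and version >= MIN_VERSION
    ):
        names.append(SERVER)
    # anthropic_api covers direct use and use through ANTHROPIC_BASE_URL.
    if env.get(BETAS) == "1" and anthropic_api and now.date() >= CUTOFF.date():
        names.append(BETAS)
    return names


later = datetime(2027, 3, 1, tzinfo=timezone.utc)
print(settings_without_effect(later, (2, 1, 345), {SERVER: "0"}, False, True))
# ['CLAUDE_CODE_AUTO_MODE_SERVER']
```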

#### Keep auto mode's checks

To keep auto mode's checks, follow these steps before February 16, 2027:

1. Update every Claude Code installation you run to v2.1.345 or later, using [the steps for each install](/docs/en/errors#claude-code-does-not-support-this-model). From that date, an earlier version can show a permission prompt, a denial, or [a request error](/docs/en/errors#auto-mode-needs-a-newer-version-of-claude-code).
2. Follow [the steps that stop the approval prompts or denials](#stop-approval-prompts-behind-a-gateway).
3. To see whether the server checks actions in a given setup, test that setup on v2.1.345 or later as [Debug auto mode checks](/docs/en/llm-gateway-protocol#debug-auto-mode-checks) describes. That section also covers a gateway that needs `CLAUDE_CODE_DISABLE_EXPERIMENTAL_BETAS=1`.
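
For step 1, you can check an install's version from a script. This minimal sketch assumes `claude --version` prints a `major.minor.patch` number somewhere in its output. The `meets_minimum` helper is hypothetical.

```python
import re
import shutil
import subprocess

MIN_VERSION = (2, 1, 345)


def meets_minimum(version_text: str) -> bool:
    """Hypothetical helper: compare the first x.y.z found with MIN_VERSION."""
    match = re.search(r"(\d+)\.(\d+)\.(\d+)", version_text)
    if match is None:
        raise ValueError(f"no version found in {version_text!r}")
    # Compare integers: as text, "2.1.99" would sort after "2.1.345".
    return tuple(int(part) for part in match.groups()) >= MIN_VERSION


if shutil.which("claude"):
    # Assumption: the version number is printed on stdout.
    output = subprocess.run(
        ["claude", "--version"], capture_output=True, text=True, check=True
    ).stdout
    print("up to date" if meets_minimum(output) else "update this install")
else:
    print("claude isn't on PATH")
```

This covers only the `claude` found on your `PATH`, so check each other install separately.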

#### Sessions without the server's checks

From February 16, 2027, you approve actions that auto mode would check, or [Claude Code denies them](#stop-approval-prompts-behind-a-gateway), in sessions such as these:

* Sessions with a non-Claude model, which Anthropic [doesn't support](/docs/en/llm-gateway)
* Sessions behind a gateway that doesn't forward [what the checks need](#make-the-session-eligible)
* Sessions in a [region without the checks yet](#why-the-notice-appears)

Actions that auto mode would check include shell commands that change something. Read-only actions and most file edits in your working directory still run without asking, apart from [protected paths](/docs/en/permission-modes#protected-paths).

In sessions without the server's checks, you see the same approval prompts or denials in [plan mode](/docs/en/permission-modes#analyze-before-you-edit-with-plan-mode) when it uses auto mode's checks. To avoid them, you can [switch permission modes](/docs/en/permission-modes#switch-permission-modes). For `-p` and Agent SDK runs, you can use [`dontAsk` mode](/docs/en/permission-modes#allow-only-pre-approved-tools-with-dontask-mode) with allow rules.
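
As a minimal sketch, a `-p` run can pair `dontAsk` mode with an explicit list of allow rules. The `--permission-mode` and `--allowedTools` flags aren't described on this page, so treat them as assumptions and confirm them with `claude --help`. The `dont_ask_command` helper, the prompt, and the rules are hypothetical examples.

```python
import shlex
from typing import List, Sequence


def dont_ask_command(prompt: str, allow_rules: Sequence[str]) -> List[str]:
    """Hypothetical helper: build the argument list for a -p run."""
    # Assumption: these flag names match your installed version.
    command = ["claude", "-p", prompt, "--permission-mode", "dontAsk"]
    if allow_rules:
        # The rules go last so the prompt isn't read as one of them.
        command += ["--allowedTools", *allow_rules]
    return command


# Example prompt and rules. Replace them with what your run needs.
command = dont_ask_command("Run the tests", ["Read", "Bash(npm test)"])
print(shlex.join(command))
# claude -p 'Run the tests' --permission-mode dontAsk --allowedTools Read 'Bash(npm test)'
```

Passing the list to `subprocess.run` keeps each rule as a single argument, so spaces and parentheses need no shell quoting.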

## Why the notice appears

On a Pro, Max, Ultra, or Team plan, you never see the notice. To find out which sessions ask the server for the classifier checks, see [Server-side classifier review](/docs/en/permission-modes#server-side-classifier-review). If you see the notice, check for these usual causes:

* **An LLM gateway or proxy is in the path**: it strips or rewrites request headers, drops request fields it doesn't recognize, or edits responses. The server then never receives the request for checks, or Claude Code never receives the results. When your configuration or the responses identify the gateway, the notice names it.
* **Server-side checks haven't reached your platform, region, or credential yet**: whether a platform or region performs them depends on that platform's rollout. If you see the notice with no gateway or proxy in the path and it keeps appearing, this is the likely cause. To confirm, contact support or your company's admin, or report it with `/feedback`.

To check a session that's in auto mode, run `/status` at the Claude Code prompt: its **Auto mode server** row reads `Enabled` while the server's checks decide the session's actions and `Disabled` once the session has fallen back.

When a gateway cuts responses short or rewrites the results into a form Claude Code can't read, you get denials with no verdict in place of this notice; see [Server-side classifier review](/docs/en/permission-modes#server-side-classifier-review).
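
The signals in this section can be combined into a rough order of diagnosis. This minimal sketch takes the **Auto mode server** row from `/status` plus two facts you supply, and returns the likely cause. The function, its parameters, and its return strings are hypothetical, and it covers only the usual causes listed above.

```python
def likely_cause(
    auto_mode_server: str, gateway_in_path: bool, no_verdict_denials: bool = False
) -> str:
    """Hypothetical triage. auto_mode_server is the row's value, such as "Enabled"."""
    if auto_mode_server not in {"Enabled", "Disabled", "Not reaching this session"}:
        raise ValueError(f"unexpected row value: {auto_mode_server}")
    # Denials with no verdict appear in place of the notice, so test them first.
    if no_verdict_denials and gateway_in_path:
        return "gateway cuts or rewrites the results"
    if auto_mode_server == "Enabled":
        return "none: the server's checks decide the session's actions"
    # From here on, the row doesn't read Enabled.
    if gateway_in_path:
        return "gateway blocks the checks or their results"
    return "rollout hasn't reached this platform, region, or credential"


print(likely_cause("Disabled", gateway_in_path=True))
# gateway blocks the checks or their results
```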

## Find classifier requests in your usage data

If you use credentials such as an API key, [cloud account](/docs/en/third-party-integrations), or Enterprise `/login` sign-in, your `/usage` and OpenTelemetry totals include Claude Code's own classifier requests on v2.1.326 and later:

* **In the [`/usage`](/docs/en/costs#track-your-costs) dialog in your terminal**: find the [classifier's model](/docs/en/permission-modes#default-classifier-model), Claude Sonnet 5 by default, under the `Usage by model` label. The row includes any other usage of that model.
* **In the [cost](/docs/en/monitoring-usage#cost-counter) and [token](/docs/en/monitoring-usage#token-counter) metrics**: filter for `"auxiliary"` in the `query_source` attribute and group by the `model` attribute. The result includes any other `"auxiliary"` usage of the classifier's model.
* **In [`api_request` events](/docs/en/monitoring-usage#api-request-event)**: filter for `"auto_mode"` in the `query_source` attribute to see individual requests. The result can include other auto mode checks. Requires Claude Code v2.1.349 or later.
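
The two OpenTelemetry filters use different `query_source` values. This minimal sketch applies both to exported data, assuming each record is flattened into an `attributes` map and each metric point's `value` is an increment rather than a running total. The record shape, helper names, model names, and numbers are hypothetical.

```python
from collections import defaultdict
from typing import Dict, Iterable, List


def auxiliary_totals_by_model(points: Iterable[dict]) -> Dict[str, float]:
    """Hypothetical helper for the cost or token metric."""
    totals: Dict[str, float] = defaultdict(float)
    for point in points:
        attributes = point["attributes"]
        if attributes.get("query_source") == "auxiliary":
            # Assumption: each value is an increment, so summing is valid.
            totals[attributes["model"]] += point["value"]
    return dict(totals)


def auto_mode_events(events: Iterable[dict]) -> List[dict]:
    """Hypothetical helper for api_request events on v2.1.349 or later."""
    return [e for e in events if e["attributes"].get("query_source") == "auto_mode"]


# Made-up metric points.
points = [
    {"attributes": {"query_source": "auxiliary", "model": "model-a"}, "value": 120},
    {"attributes": {"query_source": "auxiliary", "model": "model-a"}, "value": 80},
    {"attributes": {"query_source": "other", "model": "model-b"}, "value": 900},
]
print(auxiliary_totals_by_model(points))  # {'model-a': 200.0}
```

Treat the total for the classifier's model as an upper bound on classifier usage rather than an exact figure.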

You won't find the individual requests in the [session transcript](/docs/en/sessions#where-transcripts-are-stored).

## Related resources

* [Auto mode](/docs/en/permission-modes#eliminate-prompts-with-auto-mode): what auto mode is and what it blocks by default
* [Server-side classifier review](/docs/en/permission-modes#server-side-classifier-review): which sessions ask the server to check actions, and the Claude Code version each one requires
* [Gateway compatibility guide](/docs/en/llm-gateway-protocol#feature-pass-through): what breaks when a gateway strips headers or body fields
* [The server returned no safety verdict](/docs/en/errors#the-server-returned-no-safety-verdict): the denial you see when the server gives no verdict for an action
* [Manage costs effectively](/docs/en/costs): track token usage and reduce Claude Code costs