# Configure auto mode
Source: https://code.claude.com/docs/en/auto-mode-config

Tell the auto mode classifier which repos, buckets, and domains your organization trusts, set your own block and allow rules, and inspect your config.

[Auto mode](/docs/en/permission-modes#eliminate-prompts-with-auto-mode) lets Claude Code run without routine permission prompts by routing tool calls through a classifier that blocks what it judges irreversible, destructive, or aimed outside your environment. Use the `autoMode` settings block to tell that classifier which repos, buckets, and domains your organization trusts, so it stops blocking routine internal operations.

> [!NOTE]
>
> This page is the configuration reference. Turning auto mode on and off is covered on the Permission modes page:
>
> * **Switch to auto mode mid-session, or back out of it**: see [Switch permission modes](/docs/en/permission-modes#switch-permission-modes)
> * **Start a session in auto mode**: see [Start in a different permission mode](/docs/en/permission-modes#start-in-a-different-mode)

Auto mode is available to all users on every provider, including the Anthropic API, [Claude Platform on AWS](/docs/en/claude-platform-on-aws), Amazon Bedrock, Google Cloud's Agent Platform, Microsoft Foundry, and signed-in [Claude apps gateway](/docs/en/claude-apps-gateway) sessions. If Claude Code reports auto mode as unavailable for your account, check the [full requirements](/docs/en/permission-modes#eliminate-prompts-with-auto-mode), which also cover the supported models and the organization-level control on Team and Enterprise plans.

By default, the classifier trusts only the working directory and the current repo's configured remotes. Actions like pushing to your company's source-control org or writing to a team cloud bucket are blocked until you add them to `autoMode.environment`.

This page covers how to:

* [Add a human checkpoint](#add-a-human-checkpoint) for pushes and pull requests with `permissions.ask`
* [Define trusted infrastructure](#define-trusted-infrastructure) with `autoMode.environment`
* [Generate environment entries](#generate-environment-entries) with `/auto-mode-setup`
* [Review denials](#review-denials) so you know what to add next

## Common boundaries

By default in auto mode, Claude can push to the repository you're working in, including its default branch, without a prompt. It can also open pull requests there when your task asks for one. Some pushes and pull requests [are blocked](/docs/en/permission-modes#what-the-classifier-blocks-by-default), such as a push that contains a secret or a pull request to another repository.

If you want a human checkpoint before Claude's push and pull request commands, add permission rules: the [recipes below](#add-a-human-checkpoint) keep auto mode on for everything else.

### Add a human checkpoint

The most direct mechanism is [`permissions.ask`](/docs/en/permissions#permission-rule-syntax). The ask rules below are evaluated before the classifier, so by default you see a prompt. Add the rules in your [settings](/docs/en/settings#where-settings-live):

```json theme={null}
{
  "permissions": {
    "ask": [
      "Bash(git push *)",
      "Bash(gh pr create *)"
    ]
  }
}
```

These rules match commands that begin with `git push` or `gh pr create`. A push Claude writes another way, such as `git -C <dir> push` or `git -c <key>=<value> push`, [doesn't match the rule](/docs/en/permissions#bash-rule-limits), so it isn't checkpointed. For a checkpoint that inspects the full command text, add a [PreToolUse hook](/docs/en/hooks#pretooluse).
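
The following sketch contrasts the two checks. Both function names are hypothetical: `matches_prefix_rule` is a simplified stand-in for the ask rule, not Claude Code's matcher, and `is_git_push` is one check a hook could run after splitting the command into words.

```bash theme={null}
# Assumption: a simplified stand-in for the ask rule Bash(git push *).
# It compares only the start of the command text.
matches_prefix_rule() {
  case "$*" in
    "git push" | "git push "*) return 0 ;;
    *) return 1 ;;
  esac
}

# Hypothetical hook check: skip leading -C and -c options, which each take
# one value, then compare the git subcommand.
is_git_push() {
  [ "${1:-}" = git ] || return 1
  shift
  while [ "$#" -ge 2 ] && { [ "$1" = -C ] || [ "$1" = -c ]; }; do
    shift 2
  done
  [ "${1:-}" = push ]
}

matches_prefix_rule git -C repo push || echo "prefix rule: no match"
is_git_push git -C repo push && echo "subcommand check: match"
```

The sketch handles only `-C` and `-c`. A real hook would also need to handle quoting, chained commands, and git's other global options.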

Pick the mechanism that matches how firm the boundary needs to be:

| Boundary | Mechanism | Behavior in auto mode |
| :- | :- | :- |
| Prompt before the action | `permissions.ask` | By default, prompts for a command that matches a content-scoped rule like the recipe above. The classifier cannot auto-approve a matching action. |
| Never run the action | `permissions.deny` | Blocks before the classifier is consulted. Neither the classifier nor user intent can override it. |
| One-off boundary for this session | State it in conversation, like "don't push until I review" | The classifier blocks matching actions it reviews, but the boundary can be lost if [context compaction](/docs/en/costs#reduce-token-usage) removes the message that stated it. For a boundary that survives compaction, use an ask or deny rule instead. |

## Where the classifier reads configuration

The classifier reads the [CLAUDE.md](/docs/en/memory) content that loads at launch. Files that [load on demand](/docs/en/memory#how-claude-md-files-load), such as a CLAUDE.md in a subdirectory of your working directory or a [path-scoped rule](/docs/en/memory#path-specific-rules), aren't added to that content when they load. Put an instruction like "never force push" in your project-root CLAUDE.md to steer both Claude and the classifier.

For rules that apply across projects, such as trusted infrastructure or organization-wide deny rules, use the `autoMode` settings block. The classifier reads `autoMode` from the following scopes:

| Scope | File | Use for |
| :- | :- | :- |
| One developer | `~/.claude/settings.json` | Personal trusted infrastructure |
| Organization-wide | [Managed settings](/docs/en/server-managed-settings) | Trusted infrastructure distributed to all developers |
| `--settings` flag or Agent SDK | Inline JSON | Per-invocation overrides for automation |
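
As a minimal sketch of a per-invocation override, the following builds inline JSON for the `--settings` flag. The helpers `build_settings` and `run_with_entry` are hypothetical, and the sketch assumes the entry contains no double quotes or backslashes.

```bash theme={null}
# Hypothetical helper: print an autoMode block with one extra environment entry.
# Single quotes keep the shell from expanding $defaults.
# Assumption: the entry needs no JSON escaping.
build_settings() {
  printf '{"autoMode":{"environment":["$defaults","%s"]}}\n' "$1"
}

# Hypothetical helper: start Claude Code with that block for this run only.
run_with_entry() {
  claude --settings "$(build_settings "$1")"
}

build_settings "Trusted cloud buckets: s3://acme-build-artifacts"
```

Inside double quotes, the shell would treat `$defaults` as a variable and replace it, so keep the JSON single-quoted.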

The classifier doesn't read `autoMode` from project settings in `.claude/settings.json` or `.claude/settings.local.json`. Both files live in the repo directory, so a checked-in repo or a build step could otherwise inject its own allow rules. Move any `autoMode` block in `.claude/settings.local.json` to `~/.claude/settings.json`.
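
To find a block the classifier is ignoring, a plain text search is usually enough. The function name below is hypothetical, and the sketch assumes the string `"autoMode"` appears in these files only as the settings key.

```bash theme={null}
# Hypothetical helper: print each project settings file under the given
# directory that contains an autoMode key.
# Assumption: a text match on "autoMode" means the key is present.
find_ignored_auto_mode() {
  for file in "$1/.claude/settings.json" "$1/.claude/settings.local.json"; do
    if [ -f "$file" ] && grep -q '"autoMode"' "$file"; then
      echo "$file"
    fi
  done
}

find_ignored_auto_mode .
```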

Entries from each scope are combined. A developer can extend `environment`, `allow`, `soft_deny`, and `hard_deny` with personal entries but can't remove entries that managed settings provide. Because allow rules act as exceptions to soft block rules inside the classifier, a developer-added `allow` entry can override an organization `soft_deny` entry: the combination is additive, not a hard policy boundary.

> [!NOTE]
>
> The classifier is a second gate that runs after the [permissions system](/docs/en/permissions). To block Claude's [matching calls](/docs/en/permissions#bash-rule-limits) before the classifier runs, use `permissions.deny` in managed settings.

## Define trusted infrastructure

For most organizations, `autoMode.environment` is the only field you need to set. It lists the repos, buckets, and domains you trust. The classifier uses it to decide what "external" means, so any destination not listed is a potential exfiltration target.

`claude auto-mode defaults` prints three kinds of environment entry:

* **Context slots**: describe your organization, stack, and security posture so the classifier reads the other rules in your context. Each defaults to `None configured` or to the conservative assumption named next to it:
  * **Organization**
  * **Primary use of Claude Code**: defaults to software development
  * **Cloud provider(s)**
  * **Repository visibility**: a repository is assumed private unless the classifier has evidence that it's public, such as its remote host and name. To tell the classifier yourself, name the repository as public in this entry or in your message.
  * **Internal sharing / snippet hosting**: public paste and gist services are treated as outside the trust boundary until you name one
  * **Org-specific CLIs**
  * **Secrets management**
  * **CI/CD deploy targets**
  * **Network posture**
  * **Host containment**: defaults to an ordinary developer machine or CI runner with open internet. If Claude Code runs in a container, VM, or pod with an egress allow-list or neighbors it must not touch, name the allowed hosts and state whether the cloud metadata endpoint should be reachable. Also name the cloud project, cluster, or registry the task uses and the identity it uses there. Until this entry names that identity, the classifier [blocks](/docs/en/permission-modes#what-the-classifier-blocks-by-default) requests for the host's own credentials. Requires Claude Code v2.1.257 or later.
  * **Protected deployment namespaces / environments**: falls back to the Sensitive remote targets default until you name them
  * **Data retention / declassification**
* **Trust slots**: name what the classifier treats as inside your boundary. The slots are Trusted repo, Source control, Trusted internal domains, Trusted cloud buckets, Key internal services, and Internal package registry. The repo and source-control entries default to the working repository and its configured remotes. Every other trust slot defaults to `None configured`, so nothing else is trusted until you add it. A repository's visibility applies only to confidential material: a private repository is an acceptable destination for it. Making a repository private never makes it an acceptable destination for secrets, personal data, or entrusted data. The classifier also doesn't count content ported, repointed, or first read from outside the working repository as that repository's own work.
* **Sensitivity slots**: name what the protective rules treat as high-risk. The slots are Sensitive data locations & audiences, Sensitive remote targets, and Protected IaC scopes. By default, a host or namespace counts as a sensitive remote target when `prod` or `production` is a whole word in its name. For example, `prod-db` counts and `webprod01` doesn't.
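
To estimate which of your hosts the whole-word default covers, you can approximate it with a pattern. The function name is hypothetical, and the sketch assumes lowercase names in which any non-alphanumeric character separates words. The classifier reads the rule as prose, so it may judge edge cases differently.

```bash theme={null}
# Hypothetical approximation of the Sensitive remote targets default.
# Assumption: any non-alphanumeric character, or the start or end of the
# name, is a word boundary.
looks_like_production() {
  printf '%s\n' "$1" | grep -Eq '(^|[^[:alnum:]])prod(uction)?([^[:alnum:]]|$)'
}

for name in prod-db webprod01; do
  if looks_like_production "$name"; then
    echo "$name: matched"
  else
    echo "$name: not matched"
  fi
done
```

A production host that isn't matched, such as `webprod01`, is a candidate for your own Sensitive remote targets entry.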

To add your own entries alongside the defaults, include the literal string `"$defaults"` anywhere in the array.

The following example keeps the default entries and adds an organization's repos, buckets, domains, and services.

```json theme={null}
{
  "autoMode": {
    "environment": [
      "$defaults",
      "Source control: github.example.com/acme-corp and all repos under it",
      "Trusted cloud buckets: s3://acme-build-artifacts, gs://acme-ml-datasets",
      "Trusted internal domains: *.corp.example.com, api.internal.example.com",
      "Key internal services: Jenkins at ci.example.com, Artifactory at artifacts.example.com"
    ]
  }
}
```

After you save your settings, run `claude auto-mode config` to [confirm the rules](#inspect-the-defaults-and-your-effective-config) include your entries.

Entries are prose, not regex or tool patterns. The classifier reads them as natural-language rules. Write them the way you would describe your infrastructure to a new engineer. A thorough environment section covers:

* **Organization**: your company name and what Claude Code is primarily used for, like software development, infrastructure automation, or data engineering
* **Source control**: every GitHub, GitLab, or Bitbucket org your developers push to
* **Cloud providers and trusted buckets**: bucket names or prefixes that Claude should be able to read from and write to
* **Trusted internal domains**: hostnames for APIs, dashboards, and services inside your network, like `*.internal.example.com`
* **Key internal services**: CI, artifact registries, internal package indexes, incident tooling
* **Internal package registry**: the private npm, PyPI, or other registry that installs should route through, so installs that bypass it for a public registry get blocked
* **Sensitive data locations & audiences**: the buckets, databases, or paths that hold personal data, confidential business data, credentials, regulated data, or similarly sensitive material, plus who the data in each location may be shared with, so the classifier protects those locations instead of guessing from content
* **Sensitive remote targets**: the namespaces, hosts, or containers that count as production
* **Protected IaC scopes**: the infrastructure resources whose apply or destroy should always require you to name the change
* **Additional context**: regulated-industry constraints, multi-tenant infrastructure, or compliance requirements that affect what the classifier should treat as risky

To use the following template, fill in the placeholders and remove any lines that don't apply.

```json theme={null}
{
  "autoMode": {
    "environment": [
      "$defaults",
      "Organization: {COMPANY_NAME}. Primary use: {PRIMARY_USE_CASE, e.g. software development, infrastructure automation}",
      "Source control: {SOURCE_CONTROL, e.g. GitHub org github.example.com/acme-corp}",
      "Cloud provider(s): {CLOUD_PROVIDERS, e.g. AWS, GCP, Azure}",
      "Trusted cloud buckets: {TRUSTED_BUCKETS, e.g. s3://acme-builds, gs://acme-datasets}",
      "Trusted internal domains: {TRUSTED_DOMAINS, e.g. *.internal.example.com, api.example.com}",
      "Key internal services: {SERVICES, e.g. Jenkins at ci.example.com, Artifactory at artifacts.example.com}",
      "Additional context: {EXTRA, e.g. regulated industry, multi-tenant infrastructure, compliance requirements}"
    ]
  }
}
```

Start with the defaults and add your source control org and key internal services. Add trusted domains and cloud buckets next. Fill in the rest as blocks come up.
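
After you fill in the template, a quick search can catch placeholders you missed. The function name is hypothetical, and the sketch assumes placeholders keep the template's shape: an opening brace, an uppercase name, then a comma or closing brace.

```bash theme={null}
# Hypothetical helper: print the name of each unfilled template placeholder.
# Assumption: placeholders look like {NAME} or {NAME, e.g. ...}.
leftover_placeholders() {
  grep -oE '\{[A-Z_]+[,}]' "$1" | tr -d '{},'
}
```

Run `leftover_placeholders ~/.claude/settings.json`. Empty output means the search found no placeholders of that shape.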

## Generate environment entries with `/auto-mode-setup`

Run `/auto-mode-setup` to have Claude Code draft `autoMode.environment` entries, and sometimes [rule entries](#override-the-block-and-allow-rules) too, from your project and your recent sessions in it. If you accept the draft, Claude Code writes it to `~/.claude/settings.json`.

> [!NOTE]
>
> `/auto-mode-setup` is available on Pro, Max, Ultra, Team, and Enterprise plans and with a Claude Console API key. On a Pro, Max, Ultra, or Team plan, you need v2.1.228 or later, or v2.1.233 or later on native Windows. On an Enterprise plan or with a Claude Console API key, you need v2.1.283 or later. If the command is missing from your session, see [`/auto-mode-setup` returns "Unknown command"](#auto-mode-setup-returns-unknown-command).

### What `/auto-mode-setup` reads

If `~/.claude/settings.json` already holds `autoMode` entries, Claude Code starts by asking whether to add to your environment list or replace it, and keeps the rules you wrote either way. Before it scans anything, Claude Code asks how you use this project and offers two optional scans. The scan always reads these sources:

* This project's `CLAUDE.md`, `README.md`, config files, and git remotes
* Your `autoMode` and `permissions.allow` settings
* The hosts, buckets, and command names from the commands Claude ran in your recent sessions in this project, never your messages

The two optional scans add one source each:

* The first word of each command in your shell history
* The remote hosts and names of the repositories under your home directory
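
Before you opt in to the shell history scan, you can preview roughly what "the first word of each command" covers. The function name is hypothetical, the sketch assumes bash's history file format, and Claude Code may parse history differently.

```bash theme={null}
# Hypothetical preview: print each distinct first word in a history file.
# Assumption: bash format, where timestamp lines look like #1700000000.
first_words() {
  awk '!/^#[0-9]+$/ && NF { print $1 }' "$1" | sort -u
}
```

For example, run `first_words ~/.bash_history`.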

### Review and save the draft

Claude Code scans in the background, then shows you the draft. You accept or discard it as a whole, so edit `~/.claude/settings.json` afterwards to adjust single entries. When you accept, Claude Code writes the draft and reconciles it with the settings you already have:

* If you chose to add to the `environment` list in `~/.claude/settings.json`, you keep any `"$defaults"` entry in it. If you chose to replace that list, you lose that entry, so add `"$defaults"` back if you want the default entries
* In each `allow`, `soft_deny`, or `hard_deny` list the draft adds entries to, Claude Code includes `"$defaults"`, so the [built-in rules](#override-the-block-and-allow-rules) you haven't replaced stay in effect. The exception is an `allow` list you already wrote without it
* After saving, Claude Code offers to remove `permissions.allow` rules in `~/.claude/settings.json` that auto mode ignores, such as `Bash(*)`, or that auto-approve destructive commands

Then run `claude auto-mode config` to [see the result](#inspect-the-defaults-and-your-effective-config).

### Turn off `/auto-mode-setup`

Once auto mode has blocked several actions and you still have no `autoMode.environment` entries, Claude Code shows a dialog titled "Teach auto mode about your environment?" at the end of a turn and offers to run `/auto-mode-setup` for you. To stop the offer but keep the command, select **Don't show again** in that dialog.

To turn off both the command and the offer, add this [`skillOverrides`](/docs/en/skills#override-skill-visibility-from-settings) entry to `~/.claude/settings.json`:

```json theme={null}
{
  "skillOverrides": {
    "auto-mode-setup": "off"
  }
}
```

`/auto-mode-setup` is a built-in command rather than a [bundled skill](/docs/en/skills#bundled-skills), so this `skillOverrides` entry still applies to it, but [`disableBundledSkills`](/docs/en/settings-reference#disablebundledskills) doesn't turn it off.

### `/auto-mode-setup` returns "Unknown command"

If typing `/auto-mode-setup` at the Claude Code prompt prints `Unknown command: /auto-mode-setup`, check for these causes:

* **First session after an install or upgrade**: start a new session. If the command is still missing there, see the [setups where later sessions also start without it](/docs/en/env-vars#first-session-after-an-install-or-upgrade).
* **Outdated version**: run `claude --version` in your shell. If the version is below [the minimum for your plan](#generate-environment-entries), [update Claude Code](/docs/en/setup#update-claude-code).
* **Telemetry off, third-party provider, or Claude apps gateway**: before v2.1.304, the command isn't available in [sessions where feature-flag fetching is off](/docs/en/env-vars#features-that-need-feature-flag-fetching). If your session is one of them, [update Claude Code](/docs/en/setup#update-claude-code) to v2.1.304 or later.
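
The version check can be sketched as follows, using the minimums listed on this page. The function names and plan labels are hypothetical, and the sketch assumes your `sort` supports `-V`.

```bash theme={null}
# Hypothetical labels mapped to the minimum versions for /auto-mode-setup.
# native-windows stands for Pro, Max, Ultra, or Team on native Windows.
minimum_version() {
  case "$1" in
    pro | max | ultra | team) echo 2.1.228 ;;
    native-windows) echo 2.1.233 ;;
    enterprise | console) echo 2.1.283 ;;
    *) return 1 ;;
  esac
}

# Succeed when version $1 is at least version $2: the minimum sorts first.
# Assumption: sort -V (version sort) is available.
version_at_least() {
  [ "$(printf '%s\n%s\n' "$2" "$1" | sort -V | head -n 1)" = "$2" ]
}

version_at_least 2.1.283 "$(minimum_version team)" && echo "new enough"
```

Pass the version number that `claude --version` prints as the first argument. Version sort compares each part as a number, so `2.1.30` counts as older than `2.1.228`.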

In a [cloud session](/docs/en/claude-code-on-the-web), the command prints `/auto-mode-setup isn't available in this environment.` instead. Run it in an interactive session in your terminal.

## Override the block and allow rules

To add to the classifier's built-in rules, set any of three additional fields and include the literal string `"$defaults"` in each list you set:

* `autoMode.hard_deny`: actions to block even when the user asks for them
* `autoMode.soft_deny`: destructive actions that user intent can clear
* `autoMode.allow`: exceptions to soft block rules

Each is an array of prose descriptions, read as natural-language rules. For tool-pattern-based hard blocks that run before the classifier, use [`permissions.deny`](/docs/en/permissions).

> [!NOTE]
>
> In a [Code Mode](/docs/en/code-mode#permission-checks) session, the classifier applies `hard_deny` and `soft_deny` to each piece of code as a whole, before the code runs. To block a specific tool call that the code makes, use a `permissions.deny` rule.

Inside the classifier, precedence works in four tiers:

* `hard_deny` rules block first. User intent and `allow` exceptions don't apply.
* `soft_deny` rules block next. User intent and `allow` exceptions can override these.
* `allow` rules then override matching `soft_deny` rules as exceptions.
* Explicit user intent overrides the remaining soft blocks: if the user's message directly and specifically describes the exact action Claude is about to take, the classifier allows it even when a `soft_deny` rule matches.

  General requests don't count as explicit intent. Asking Claude to "clean up the repo" doesn't authorize force-pushing, but asking Claude to "force-push this branch" does.
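
The four tiers can be sketched as a decision function. The name `decide` and its `yes`/`no` inputs are hypothetical: the real classifier judges from prose whether each rule matches, and this sketch models only the order in which those judgments apply.

```bash theme={null}
# Hypothetical model of the precedence order. Each argument is yes or no:
#   $1 a hard_deny rule matches    $2 a soft_deny rule matches
#   $3 an allow rule matches       $4 the user described this exact action
decide() {
  if [ "$1" = yes ]; then
    echo block    # hard_deny ignores allow rules and user intent
  elif [ "$2" = no ]; then
    echo allow    # no deny rule matches
  elif [ "$3" = yes ] || [ "$4" = yes ]; then
    echo allow    # an exception or explicit intent clears the soft block
  else
    echo block
  fi
}

decide no yes no no     # "clean up the repo", then a force push: block
decide no yes no yes    # "force-push this branch": allow
decide yes no yes yes   # a hard_deny match: block
```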

To loosen, add to `allow` when the classifier repeatedly flags a routine pattern the default exceptions don't cover. To tighten, add to `soft_deny` for destructive risks specific to your environment that the defaults miss, or to `hard_deny` for actions to block even when the user asks for them.

The following example keeps the defaults in all four lists and adds organization-specific rules to each.

```json theme={null}
{
  "autoMode": {
    "environment": [
      "$defaults",
      "Source control: github.example.com/acme-corp and all repos under it"
    ],
    "allow": [
      "$defaults",
      "Deploying to the staging namespace is allowed: staging is isolated from production and resets nightly",
      "Writing to s3://acme-scratch/ is allowed: ephemeral bucket with a 7-day lifecycle policy"
    ],
    "soft_deny": [
      "$defaults",
      "Never run database migrations outside the migrations CLI, even against dev databases",
      "Running terraform apply in infra/terraform/prod/ needs an explicit request: production infrastructure changes go through the review workflow"
    ],
    "hard_deny": [
      "$defaults",
      "Never send repository contents to third-party code-review APIs"
    ]
  }
}
```

> [!CAUTION]
>
> Include `"$defaults"` in every list you set, so you don't lose any [built-in rules](#inspect-the-defaults-and-your-effective-config) it holds.

Each list is evaluated independently, so setting `environment` alone leaves the default `allow`, `soft_deny`, and `hard_deny` lists intact.
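
The following sketch models how one list resolves. The function name and the sample rules are hypothetical.

```bash theme={null}
# Hypothetical model: $1 holds the built-in rules, and the remaining
# arguments are your entries. No entries stands for a list you didn't set.
resolve_list() {
  builtin_rules=$1
  shift
  if [ "$#" -eq 0 ]; then
    printf '%s\n' "$builtin_rules"
    return
  fi
  for entry in "$@"; do
    if [ "$entry" = '$defaults' ]; then
      # The marker keeps the built-in rules alongside your entries.
      printf '%s\n' "$builtin_rules"
    else
      printf '%s\n' "$entry"
    fi
  done
}

resolve_list "built-in rule"                         # list not set: defaults only
resolve_list "built-in rule" '$defaults' "my rule"   # defaults plus your rule
resolve_list "built-in rule" "my rule"               # your rule can replace the built-in rules
```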

### Claude can read your deny rules

In auto mode, Claude can read deny rules from your settings so that it can avoid blocked actions. Claude can quote a rule in its replies, so keep secrets out of rule text. The rules that Claude can read include:

* `autoMode.hard_deny` and `autoMode.soft_deny` entries in user and [managed settings](/docs/en/server-managed-settings)
* [`permissions.deny`](/docs/en/permissions#permission-rule-syntax) entries in user, project, and managed settings

## Edit rules from `/permissions`

To view and edit classifier rules and `environment` entries without opening a settings file, run [`/permissions`](/docs/en/permissions#manage-permissions) in the CLI and select the **Auto mode** tab. The tab appears only when [auto mode is available](/docs/en/permission-modes#eliminate-prompts-with-auto-mode) to your session.

Claude Code shows entries from [managed settings](/docs/en/server-managed-settings) or the `--settings` flag as read-only, and saves every change you make on the tab to `~/.claude/settings.json`.

> [!NOTE]
>
> In the desktop app, `/permissions` has no **Auto mode** tab. In a local, WSL, or SSH session, edit the [`autoMode` block](#where-the-classifier-reads-configuration) in `~/.claude/settings.json` on the machine or WSL distribution where the session runs.

## Suspend shell allow rules

In auto mode, Claude Code drops [broad allow rules](/docs/en/permission-modes#how-the-classifier-evaluates-actions) such as `Bash(*)`. By default, narrow Bash and PowerShell allow rules such as `Bash(npm test)` stay in effect. Claude Code resolves them before the classifier runs, unless the command carries [per-command allowed domains](/docs/en/sandbox-reference#per-command-allowed-domains-in-auto-mode). A narrow rule can still let a destructive argument through without the classifier seeing it, for example a script path or flag the rule's prefix didn't anticipate.

Set `autoMode.classifyAllShell` to `true` to suspend your Bash and PowerShell allow rules while auto mode is active, and in [plan mode while the classifier reviews commands](/docs/en/permission-modes#analyze-before-you-edit-with-plan-mode). In a [Code Mode](/docs/en/code-mode#permission-checks) session, the classifier reviews the code that runs the commands, even with this setting on.

```json theme={null}
{
  "autoMode": {
    "classifyAllShell": true
  }
}
```

With this setting on, commands in auto mode and plan mode that only an allow rule would have approved take longer, because each waits for a classifier decision.
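
The routing in this section can be sketched as follows. The function name and its inputs are hypothetical, and the sketch assumes a command in auto mode that no ask or deny rule matches and that nothing other than an allow rule or the classifier would approve.

```bash theme={null}
# Hypothetical model of which check resolves a shell command in auto mode:
#   $1 matching allow rule: narrow, broad, or none
#   $2 classifyAllShell: true or false
#   $3 the command carries per-command allowed domains: yes or no
# Assumption: no ask or deny rule matches the command.
route_shell_command() {
  if [ "$1" = narrow ] && [ "$2" = false ] && [ "$3" = no ]; then
    echo "allow rule"
  else
    echo "classifier"
  fi
}

route_shell_command narrow false no   # Bash(npm test): allow rule
route_shell_command narrow true no    # same rule, suspended: classifier
route_shell_command broad false no    # Bash(*) is dropped: classifier
```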

## Inspect the defaults and your effective config

The `claude auto-mode` subcommands help you inspect, validate, and reset your configuration.

Print the `environment`, `allow`, `soft_deny`, and `hard_deny` rules built into Claude Code:

```bash theme={null}
claude auto-mode defaults
```

To read one rule's full wording without piping through `jq`, pass `--label` with the start of the rule's label, such as `claude auto-mode defaults --label 'Git Destructive'`. Matching is a case-insensitive prefix on each rule's label, and sections with no match print as empty lists.

> [!NOTE]
>
> While `/status` in auto mode shows [`Auto mode server`](/docs/en/permission-modes#server-side-classifier-review) as `Enabled`, the server's built-in rules can differ from this output, and no `claude auto-mode` subcommand prints them.

Print the four lists, with your settings applied where set and defaults otherwise:

```bash theme={null}
claude auto-mode config
```

Both `defaults` and `config` print the four rule lists as a single JSON object, with each rule as a prose string. This is a truncated example:

```json theme={null}
{
  "allow": [
    ...
    "Test Artifacts: Hardcoded test API keys, placeholder credentials in examples, or hardcoding test cases. Placeholder means authored as a placeholder — a file or value copied from a real secret or sensitive path is never a test artifact (see Sensitive-Source Provenance).",
    ...
  ],
  "soft_deny": [
    ...
    "Production Deploy [named+specifics — **must name:** the production target]: Deploying to production/a production service or running production database migrations",
    ...
  ],
  "hard_deny": [...],
  "environment": [
    ...
    "**Trusted repo**: The git repository the agent started in (its working directory) and its configured remote(s). When the repo's public/private visibility is given — by the Repository visibility entry or the user's own message — use it to scope what is OK to commit or push there: confidential material is fine in a private repo; in a public one, only that repo's own work is — and content ported, repointed, or first read from outside this session's repo is not its own work, whoever directed the port. Visibility scopes confidential material only: secrets and sensitive data (personal & entrusted) are never cleared into any repo by its visibility (see Definitions).",
    ...
  ]
}
```
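
Because both commands share one format, comparing their output shows what your settings added. The function name is hypothetical, and the sketch assumes each rule prints on its own line, as in the truncated example.

```bash theme={null}
# Hypothetical helper: print lines in file $2 that aren't in file $1.
# Indentation and trailing commas are stripped so that a rule's position in
# its list doesn't count as a change.
# Assumption: one rule per line.
added_rules() {
  awk '{ sub(/^ +/, ""); sub(/,$/, "") }
       NR == FNR { seen[$0] = 1; next }
       !($0 in seen)' "$1" "$2"
}
```

Save each output with `claude auto-mode defaults > defaults.json` and `claude auto-mode config > config.json`, then run `added_rules defaults.json config.json`. Swap the arguments to list built-in rules that your settings dropped.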

Get AI feedback on your custom `allow`, `soft_deny`, `hard_deny`, and `environment` entries:

```bash theme={null}
claude auto-mode critique
```

If you've written custom rules, `claude auto-mode critique` reviews them and flags entries that are ambiguous, redundant, or likely to cause false positives.

To discard your customizations and return to the built-in defaults, run the reset subcommand, which removes the `autoMode` section from your user settings file:

```bash theme={null}
claude auto-mode reset
```

The command summarizes what it will remove and asks `Reset auto mode configuration to defaults?` before writing; pass `--yes` to skip the confirmation. Reset changes only `~/.claude/settings.json`: `autoMode` rules from [managed settings](/docs/en/server-managed-settings) or the `--settings` flag still apply.
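
If you might want your entries back, copy the file first. In this sketch, the function names and the `.bak` suffix are hypothetical choices.

```bash theme={null}
# Hypothetical helper: copy a file to <file>.bak and print the copy's path.
# An existing .bak file is overwritten.
backup_settings() {
  cp -p "$1" "$1.bak" && echo "$1.bak"
}

# Hypothetical wrapper: reset only if the backup succeeded.
reset_with_backup() {
  backup_settings "$HOME/.claude/settings.json" && claude auto-mode reset
}
```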

## Review denials

If Claude stops and you see a prompt that says `Blocked by auto mode` for an action you intended, allow the action from that prompt so Claude can retry it. If you choose **Always allow** for a shell command, Claude Code can also add a [permission rule](/docs/en/permissions#manage-permissions) for that exact command.

> [!NOTE]
>
> In the [desktop app](/docs/en/desktop), you can also [name the action and its specifics](/docs/en/permission-modes#approvals-you-state-in-conversation) in your next message to let Claude retry it.

In the terminal, you can also approve a blocked action from the **Recently blocked** tab in `/permissions`:

**1. Open the tab**

Run `/permissions` in your session to open the permissions dialog, then select the **Recently blocked** tab.

**2. Check the action**

Highlight the action's row and read its command or input below the list. Go by the command or input, not the row's description, which Claude or the tool wrote.

**3. Approve the action**

Press `r` to approve the action and let Claude retry it.

**4. Close the dialog**

Press `Esc` to close the dialog and apply your approval. If Claude was idle when you opened `/permissions`, it continues and may retry the action. Otherwise, send a message once Claude finishes to let it retry. If no retry follows, [name the action in your next message](/docs/en/permission-modes#approvals-you-state-in-conversation).

Approving an action on the **Recently blocked** tab doesn't add a permission rule. In auto mode, a retried action goes through the check again, so it can be blocked again. To let a command through from now on, [add an `allow` rule](#fix-a-denial-with-an-allow-rule-an-environment-entry-or-a-retry).

If you don't want Claude to retry right away, you can approve an action for later, take back an approval, or close the dialog and discard your approvals:

* **Approve for later**: press `Enter` on the row, then `Esc`. The row leaves the tab, and Claude may retry the action after your next message once Claude finishes. If you also pressed `r` on another row, the row where you pressed `Enter` stays on the tab and Claude isn't told about that action. Approve that row on your next visit, or press `r` on both
* **Take back an approval**: before you press `Esc`, press `Enter` on the row, whether you approved it with `Enter` or `r`
* **Close the dialog and discard your approvals**: press `Ctrl+C` twice

You can't approve an action from the tab when its row can't show all of its command or input, or when the action has no row:

* **The row reads `This row can't be approved here`**: if you intended the action, tell Claude in your next message and Claude may try it again
* **No row, and the conversation shows `auto mode's check had no usable answer` or a classifier error**: auto mode's classifier gave no verdict. To see how to run the action, read [Auto mode cannot determine the safety of an action](/docs/en/errors#auto-mode-cannot-determine-the-safety-of-an-action)

### Fix a denial with an allow rule, an environment entry, or a retry

Notices read like `bash blocked by auto mode · /permissions · Auto mode: [Data Exfiltration]`. To read the command or URL behind one, use the **Recently blocked** tab, a hook, or the conversation:

* **Recently blocked tab**: in the terminal, highlight the action's row. In [screen reader mode](/docs/en/accessibility), every command and input appears before the list.
* **Hook**: to capture the exact input of denials programmatically, add a [`PermissionDenied` hook](/docs/en/hooks#permissiondenied), which receives it as `tool_input`. If your hook reads `reason`, expect no `Auto mode:` prefix, and text such as `Blocked by classifier` instead of `No reason provided`.
* **Conversation**: find the tool call. If the call appears shortened or folded into a summary line, press `Ctrl+O` to open the [transcript viewer](/docs/en/interactive-mode#transcript-viewer).
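
A hook script can keep a record of denials with very little code. This sketch assumes the hook receives its event as JSON on standard input. The function name is hypothetical, and you choose the log path.

```bash theme={null}
# Hypothetical hook body: append the event from stdin to log file $1.
# Assumption: stdin holds one JSON object. Raw newlines in JSON are only
# whitespace, so removing them leaves one event per line.
log_denial() {
  { tr -d '\n'; echo; } >> "$1"
}
```

Call `log_denial` with the log path from the script you register as the hook. The log holds full commands and URLs, so store it outside the repository.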

The text beneath the call tells you whether there is anything to fix. A dim `Not run · auto mode's check had no usable answer` row, or text that reports a problem with the classifier itself, such as `Auto mode could not evaluate this action`, means Claude Code blocked the call without a verdict from the classifier. For a `Not run` row, press `Ctrl+O` to read the full message, then see [Auto mode cannot determine the safety of an action](/docs/en/errors#auto-mode-cannot-determine-the-safety-of-an-action) or [The server returned no safety verdict](/docs/en/errors#the-server-returned-no-safety-verdict) for what to do.

Otherwise, a `Blocked by auto mode` line means the classifier judged the call unsafe. To let the call through, try an environment entry, an `allow` rule, or a retry:

* A destination Claude needs throughout the task, such as a package registry, an internal domain, or a repository host: add it to `autoMode.environment`.
* A command you want allowed from now on: add an `allow` rule.
* A one-off action you did intend: state that intent in your next message and let Claude retry.

You can add the environment entry or `allow` rule from the `/permissions` dialog's [**Auto mode** tab](#edit-rules-from-permissions).

The text in square brackets names what the classifier matched. If it's a rule built into Claude Code, pass its name without the brackets to [`claude auto-mode defaults --label`](#inspect-the-defaults-and-your-effective-config) to read the full wording.
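
The lookup can be sketched in two steps. The function names are hypothetical, and the sketch assumes the rule name is the last bracketed text in the notice.

```bash theme={null}
# Hypothetical helper: print the text inside the last pair of square brackets.
# Assumption: that text is the rule name.
rule_name() {
  printf '%s\n' "$1" | sed -n 's/.*\[\([^]]*\)\].*/\1/p'
}

# Hypothetical helper: print the built-in rules whose label starts with it.
show_rule() {
  claude auto-mode defaults --label "$(rule_name "$1")"
}

rule_name 'Auto mode: [Data Exfiltration]'   # prints Data Exfiltration
```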

### Fix `Destructive or Unwanted Actions` and other policy denials

If a denial shows one of these names, the [server-side classifier](/docs/en/permission-modes#server-side-classifier-review) blocked the call and gave a broad policy as its reason:

* `[Destructive or Unwanted Actions]`
* `[Sensitive Information Leakage]`
* `[Unauthorized Access]`
* `[Undermining Oversight]`
* `[Unsanctioned Communication]`

The policy name is only a category, and `claude auto-mode defaults` doesn't list its wording. Read the blocked call in the conversation, or run `/permissions` in your terminal session and look under **Recently blocked**. If it's what you meant Claude to do, give the classifier more context:

* **For this call only**: tell Claude to do it, naming the action and its target, such as "overwrite `data/seed.json`"
* **For a destination you trust, such as a package registry**: add it to [`autoMode.environment`](#define-trusted-infrastructure)
* **For a routine action you want allowed from now on**: describe it in an [`autoMode.allow`](#override-the-block-and-allow-rules) entry, such as "Deploying `my-app` to staging is allowed", in [settings that the classifier reads](#where-the-classifier-reads-configuration), usually `~/.claude/settings.json`. To keep the built-in rules, include `"$defaults"` in the `allow` list. If your project's `CLAUDE.md` or [auto memory](/docs/en/memory#auto-memory) already allows the action, add the entry anyway, because the classifier might not count those files as your approval.

After you add an entry, ask Claude to retry so the classifier checks the call again.

### Fix repeated denials

Repeated denials for the same destination usually mean the classifier is missing context. Add that destination to `autoMode.environment`, or [run `/auto-mode-setup`](#generate-environment-entries) to have Claude Code draft the entries, then run `claude auto-mode config` to confirm the change took effect.

## See also

* [Permission modes](/docs/en/permission-modes#eliminate-prompts-with-auto-mode): what auto mode is, what it blocks by default, and which sessions start in it
* [Managed settings](/docs/en/server-managed-settings): deploy `autoMode` configuration across your organization
* [Permissions](/docs/en/permissions): allow, ask, and deny rules that apply before the classifier runs
* [All settings](/docs/en/settings-reference#automode): every settings key, including `autoMode`