# Claude apps gateway for Amazon Bedrock, Claude Platform on AWS, Google Cloud, and Microsoft Foundry
Source: https://code.claude.com/docs/en/claude-apps-gateway

Run Claude Code through Amazon Bedrock, Claude Platform on AWS, Google Cloud, or Microsoft Foundry behind a self-hosted gateway with SSO sign-in, per-group model access, and OTLP telemetry.

> [!NOTE]
>
> The Claude apps gateway is designed for organizations that must, or prefer to, route inference through their own cloud provider, for example to meet [data residency](/docs/en/claude-apps-gateway-deploy#compliance-posture) requirements. If you don't have this requirement, and want access to other features such as SCIM provisioning or Claude Code on web and mobile, Claude Enterprise may be a better fit. To compare deployment methods, see [feature availability](/docs/en/feature-availability).
>
> Claude Code uses one sign-in at a time: a gateway sign-in takes the place of a Claude for Teams or Enterprise login. Gateway sessions don't fetch the [server-managed settings](/docs/en/server-managed-settings) you set in the claude.ai admin console, so deliver them from the gateway's [`managed` block](/docs/en/claude-apps-gateway-config#managed). Leave `forceLoginMethod` and `forceLoginOrgUUID` out of that block, or [some signed-in sessions exit at startup](/docs/en/claude-apps-gateway-config#client-side-managed-settings). See [Availability and limitations](#availability-and-limitations) for what gateway sessions lose.

Claude apps gateway is a self-hosted service that sits between your developers' Claude Code clients and your model provider. Developers sign in with your corporate identity provider (IdP) instead of holding API keys or cloud credentials. The gateway holds the upstream credential, enforces model access and [managed settings](/docs/en/managed-settings) by IdP group, and relays usage telemetry to your own observability stack.

The gateway is included in the `claude` binary, so the same executable that runs Claude Code on a laptop runs the gateway server with `claude gateway --config gateway.yaml`.

Companion pages go deeper. The [configuration reference](/docs/en/claude-apps-gateway-config) covers every option in the YAML file the quickstart writes, and the [deployment guide](/docs/en/claude-apps-gateway-deploy) covers per-IdP setup, Kubernetes and Cloud Run deployment, and operations.

## Why Claude apps gateway

Claude apps gateway is Anthropic's own [gateway](/docs/en/gateways), tested alongside each Claude Code release. It forwards the [`anthropic-beta`](https://platform.claude.com/docs/en/api/beta-headers) values and request fields that Claude Code sends, so operators don't need to maintain a separate allowlist.

A deployed gateway gives you these features:

* **Credentials**: the upstream API key or cloud credential lives only in your infrastructure. Developers authenticate with corporate SSO and receive [short-lived bearer tokens](/docs/en/claude-apps-gateway-config#session).
* **Access control**: your IdP groups map to model allowlists, [managed settings](/docs/en/managed-settings) policies, and [upstreams](/docs/en/claude-apps-gateway-config#send-each-team-to-its-own-upstream). The gateway enforces model access server-side and selects each group's managed settings policy, which the CLI applies at the [managed settings tier](/docs/en/settings#settings-precedence).
* **Telemetry**: each configured destination receives [OpenTelemetry Protocol (OTLP) metrics](/docs/en/monitoring-usage) with token counts, model, and user identity by default, with logs and traces as per-destination opt-ins.
* **Upstream routing**: clients speak the Anthropic Messages API to the gateway, and the gateway translates for each upstream, with failover between them. An upstream can be Amazon Bedrock, [Claude Platform on AWS](/docs/en/claude-platform-on-aws), [Claude Models on Google Cloud (Anthropic managed)](/docs/en/claude-apps-gateway-config#claude-models-on-google-cloud-anthropic-managed), Google Cloud's Agent Platform, Microsoft Foundry, or the Anthropic API. You can change regions, providers, or failover order without developers noticing or reconfiguring.
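
The access control and upstream routing features combine into one request path: check the model against the matched policy's allowlist, then try each upstream in order. The following is a conceptual sketch of that path, not the gateway's code. The function names and the error classes are for illustration.

```python
from collections.abc import Callable, Sequence


class ModelNotAllowed(Exception):
    """Hypothetical error: the policy's allowlist doesn't include the model."""


class UpstreamUnavailable(Exception):
    """Hypothetical error: an upstream failure that fails over."""


def forward(
    request: dict,
    allowed_models: set[str],
    upstreams: Sequence[tuple[str, Callable[[dict], dict]]],
) -> dict:
    """Enforce model access, then return the first upstream's response."""
    # allowed_models holds the models the developer's matched policy grants.
    if request["model"] not in allowed_models:
        raise ModelNotAllowed(request["model"])

    failures = []
    for name, send in upstreams:
        try:
            return send(request)
        except UpstreamUnavailable as exc:
            # Record the failure and fall through to the next upstream.
            failures.append(f"{name}: {exc}")
    raise UpstreamUnavailable("; ".join(failures))
```

Because both steps run server-side, reordering `upstreams` changes where requests go without changing what the client sends.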

![Diagram showing Claude Code clients and Claude Desktop connecting over HTTPS with bearer tokens to a self-hosted Claude apps gateway inside your infrastructure, which signs users in against your IdP, stores auth state in PostgreSQL, relays telemetry to your OTLP collector, and forwards inference to Amazon Bedrock, Claude Platform on AWS, Google Cloud, Microsoft Foundry, or the Anthropic API](https://mintcdn.com/claude-code/gL7ZNMqlDOLl_1GR/images/claude-gateway-architecture.svg?fit=max\&auto=format\&n=gL7ZNMqlDOLl_1GR\&q=85\&s=ee639bd50f643e8f461a1fa9be3a6274)

To see which data reaches Anthropic, see [Data flow](/docs/en/claude-apps-gateway-deploy#data-flow).

### Other gateway implementations

If you already run an LLM gateway or API gateway that meets your needs, keep using it; [Other LLM gateways](/docs/en/llm-gateway) covers configuring Claude Code against it.

The [gateway compatibility guide](/docs/en/llm-gateway-protocol) documents what Claude Code expects from any gateway: the endpoints it calls, the headers and body fields to forward, and what stops working when they're stripped. A running Claude apps gateway also serves its own protocol reference at `GET /protocol`, which describes the endpoints it exposes to Claude Code clients: SSO sign-in, inference, managed settings delivery, model discovery, and telemetry. Fetch it with `curl https://claude-gateway.internal.example.com/protocol` from any deployed gateway, such as the one the [quickstart](#quickstart) below produces.

Breaking changes to the protocol are announced in advance, but indefinite backwards compatibility isn't guaranteed.

> [!NOTE]
>
> A gateway sign-in token identifies the developer who approved the sign-in, not the program that uses it. Claude Code signs in without a client ID or secret of its own, so a gateway has no way to verify which program is signing in. Any client can set `User-Agent` and other request fields, so use them for routing or metrics, not as proof that a request comes from Claude Code.

## Quickstart

This quickstart walks through the minimal path: register an OAuth client in your IdP, write a `gateway.yaml`, run the gateway alongside Postgres with Docker Compose, and verify sign-in end to end. It uses an Amazon Bedrock upstream. To use another upstream, swap the `upstreams` block as shown in the [configuration reference](/docs/en/claude-apps-gateway-config#upstreams).

> [!NOTE]
>
> **Deploy on your private network.** `/login` refuses a gateway on a public address, because a trusted gateway can push settings that run commands on developer machines. Put the gateway behind an internal load balancer or VPN and give it a hostname that resolves to private IPs only. If your internal network is numbered from public IPv4 space your organization owns, see [Allow a gateway on public address space you own](#allow-a-gateway-on-public-address-space-you-own).

### Prerequisites

Have these in place before you start:

| You need | Details |
| - | - |
| Claude Code v2.1.195 or later | Both the machine running the gateway server and each developer's machine must be on v2.1.195 or later; run `claude update` to get the latest release. |
| OpenID Connect (OIDC) identity provider | Okta, Microsoft Entra ID, Google Workspace, Keycloak, Dex, or any other OIDC-compliant IdP such as PingFederate. SAML and LDAP aren't supported. |
| PostgreSQL 11 or later | Backs the device sign-in flow and rate-limit counters. A managed PostgreSQL service works, including the smallest tier; see [which databases are supported](/docs/en/claude-apps-gateway-deploy#postgres). TLS via [`?sslmode=verify-full`](/docs/en/claude-apps-gateway-deploy#postgres) is recommended. PostgreSQL 11, 12, and 13 require Claude Code v2.1.290 or later on the gateway server. |
| Model upstream | Amazon Bedrock credentials, Claude Platform on AWS credentials, Google Cloud credentials, a Microsoft Foundry resource, or an Anthropic API key |
| HTTPS | The gateway must be reachable over `https://` from developer laptops and from any browser used for sign-in; the gateway serves the device-verification page on the same listener. Either provide a TLS cert via `listen.tls` or run behind a TLS-terminating ingress, and set `listen.public_url` to the external origin in both cases. At `/login`, Claude Code accepts a plain `http://` origin only when the gateway host is loopback: `localhost`, `127.0.0.1`, or `::1`. |
| Private-network address | Claude Code's `/login` requires the gateway's hostname or IP address to resolve only to private addresses: RFC 1918 ranges, link-local ranges, CGNAT `100.64.0.0/10`, IPv6 ULA `fc00::/7`, and loopback. See the [threat model](/docs/en/claude-apps-gateway-deploy#threat-model-summary). If your internal network is numbered from public IPv4 space your organization owns, [declare those blocks](#allow-a-gateway-on-public-address-space-you-own) so `/login` accepts a gateway there. |
| Linux runtime | Deploy the gateway server on the native Linux binary. macOS works for local development only, and Windows isn't supported as a server platform. |
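
To catch a stray public DNS record before developers do, you can test the private-address prerequisite yourself. This is a minimal sketch built from the ranges in the table, not Claude Code's own check. The function names are hypothetical, and counting IPv6 `fe80::/10` as one of the link-local ranges is an assumption.

```python
import ipaddress
import socket

PRIVATE_NETWORKS = [
    ipaddress.ip_network(block)
    for block in (
        "10.0.0.0/8", "172.16.0.0/12", "192.168.0.0/16",  # RFC 1918
        "169.254.0.0/16",                                 # IPv4 link-local
        "fe80::/10",                                      # IPv6 link-local (assumption)
        "100.64.0.0/10",                                  # CGNAT
        "fc00::/7",                                       # IPv6 ULA
        "127.0.0.0/8", "::1/128",                         # loopback
    )
]


def is_private(address: str) -> bool:
    """Return True if the address falls inside any listed range."""
    ip = ipaddress.ip_address(address.split("%")[0])  # drop any IPv6 zone ID
    return any(ip in network for network in PRIVATE_NETWORKS)


def resolve(host: str) -> set[str]:
    """Return every address the host resolves to on this machine."""
    return {info[4][0] for info in socket.getaddrinfo(host, None)}


def public_addresses(addresses) -> list[str]:
    """Return the addresses that break the rule; an empty list means it passes."""
    return sorted(address for address in addresses if not is_private(address))
```

Run `public_addresses(resolve("claude-gateway.internal.example.com"))` with your own hostname from a developer machine, because DNS answers can differ by network.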

When `HTTPS_PROXY` or `HTTP_PROXY` applies to the gateway host, sign-in also needs one of two things on developer machines: a proxy whose hostname resolves to private addresses, or the gateway host listed in `NO_PROXY`. If those machines also set the lowercase `no_proxy`, add the gateway host there too; otherwise model requests still go through the proxy.
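
A provisioning script can apply the `NO_PROXY` option to both spellings of the variable. This sketch assumes comma-separated values, and `exempt_from_proxy` is a hypothetical helper name.

```python
def exempt_from_proxy(env: dict[str, str], host: str) -> dict[str, str]:
    """Return a copy of env with host added to NO_PROXY, and to no_proxy if set."""
    updated = dict(env)
    names = ["NO_PROXY"] + (["no_proxy"] if "no_proxy" in env else [])
    for name in names:
        # Assumption: entries are separated by commas.
        entries = [e.strip() for e in updated.get(name, "").split(",") if e.strip()]
        if host not in entries:
            entries.append(host)
        updated[name] = ",".join(entries)
    return updated


env = exempt_from_proxy({"no_proxy": "localhost"}, "claude-gateway.internal.example.com")
print(env["NO_PROXY"])  # claude-gateway.internal.example.com
print(env["no_proxy"])  # localhost,claude-gateway.internal.example.com
```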

### Steps

To run the gateway and sign in one developer, follow these steps:

**1. Register an OAuth client in your IdP**

Decide the gateway's hostname first, because the redirect URI must match it. Create a new OIDC web application and set the redirect URI to `https://claude-gateway.<your-domain>/oauth/callback`, using the same host you will set in [`listen.public_url`](/docs/en/claude-apps-gateway-config#listen) in step 3. Note the `client_id` and `client_secret`. Per-IdP instructions are in [Identity provider setup](/docs/en/claude-apps-gateway-deploy#identity-provider-setup).
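
If you script the IdP registration, deriving the redirect URI from `public_url` keeps the two values from drifting apart. This is a minimal sketch: `redirect_uri` is a hypothetical helper, and it also applies the HTTPS prerequisite that allows plain `http://` only for loopback hosts.

```python
from urllib.parse import urlsplit

LOOPBACK_HOSTS = {"localhost", "127.0.0.1", "::1"}


def redirect_uri(public_url: str) -> str:
    """Hypothetical helper: build the redirect URI to register in the IdP."""
    parts = urlsplit(public_url)
    # Plain http:// is accepted at /login only for a loopback host.
    if parts.scheme != "https" and parts.hostname not in LOOPBACK_HOSTS:
        raise ValueError(f"{public_url} must use https://")
    return public_url.rstrip("/") + "/oauth/callback"


print(redirect_uri("https://claude-gateway.internal.example.com"))
# https://claude-gateway.internal.example.com/oauth/callback
```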

**2. Provision a PostgreSQL database**

Give the gateway a database role that can create and alter tables, because the gateway runs its own schema migrations at boot. See [`store`](/docs/en/claude-apps-gateway-config#store).

**3. Write gateway.yaml**

Save this minimal config as `gateway.yaml`, with your own `public_url`, `oidc`, and [`upstreams`](/docs/en/claude-apps-gateway-config#upstreams) values:

```yaml gateway.yaml
listen:
  host: 0.0.0.0
  port: 8080
  # Required unless host is a loopback address. Used for the IdP
  # redirect_uri and the discovery document.
  public_url: https://claude-gateway.internal.example.com

oidc:
  issuer: https://login.example.com        # must serve /.well-known/openid-configuration
  client_id: 0oa1example2
  client_secret: ${OIDC_CLIENT_SECRET}
  allowed_email_domains: [example.com]     # reject id_tokens outside your org
  userinfo_fallback: true                  # for IdPs whose id_token omits email/groups; harmless otherwise

session:
  jwt_secret: ${GATEWAY_JWT_SECRET}        # openssl rand -base64 32
  ttl_hours: 1                             # session lifetime

store:
  postgres_url: ${GATEWAY_POSTGRES_URL}    # managed Postgres: add ?sslmode=verify-full and trust its CA

upstreams:
  - provider: bedrock
    region: us-east-1
    auth: {}                               # empty: AWS default credential chain
                                           # (IRSA, EC2/ECS task role, env vars, ~/.aws)

# Models are translated per upstream automatically. The built-in catalog
# maps claude-opus-4-8 to us.anthropic.claude-opus-4-8, for example.
# Set false and add a `models:` list to expose only specific models.
auto_include_builtin_models: true
```

The gateway reads secrets through `${ENV_VAR}` expansion, so you can keep this file in version control. For provisioned-throughput ARNs, non-US regions, or [Opus 5.6 and Sonnet 5.6](/docs/en/claude-apps-gateway-config#offer-a-later-opus-or-sonnet), add a [`models`](/docs/en/claude-apps-gateway-config#models) block.
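
Before the first boot, it helps to confirm that every `${ENV_VAR}` the file references is set. This sketch is a preflight check, not the gateway's expansion logic; the helper names and the variable-name pattern are assumptions. It also generates a `jwt_secret` value in the same form as `openssl rand -base64 32`.

```python
import base64
import re
import secrets
from collections.abc import Mapping

# Assumption: variable names follow the usual shell identifier rules.
VARIABLE = re.compile(r"\$\{([A-Za-z_][A-Za-z0-9_]*)\}")


def missing_variables(config_text: str, env: Mapping[str, str]) -> list[str]:
    """Return referenced variables that are unset or empty in env."""
    return sorted(name for name in set(VARIABLE.findall(config_text)) if not env.get(name))


def new_jwt_secret() -> str:
    """Return 32 random bytes, base64-encoded."""
    return base64.b64encode(secrets.token_bytes(32)).decode("ascii")


sample = "client_secret: ${OIDC_CLIENT_SECRET}\njwt_secret: ${GATEWAY_JWT_SECRET}\n"
print(missing_variables(sample, {"GATEWAY_JWT_SECRET": new_jwt_secret()}))
# ['OIDC_CLIENT_SECRET']
```

For a real check, pass the contents of `gateway.yaml` and `os.environ`.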

> [!NOTE]
>
> The Amazon Bedrock upstream needs an AWS principal with `bedrock:InvokeModel` and `bedrock:InvokeModelWithResponseStream` on both the `inference-profile/us.anthropic.*` ARNs and the underlying `foundation-model/anthropic.*` ARNs. It also needs Anthropic's one-time use case form submitted for the account from the Bedrock console's Model catalog.
>
> Supply the credential with IRSA on EKS, an ECS task role, or an EC2 instance profile rather than static keys. See [Amazon Bedrock](/docs/en/claude-apps-gateway-config#amazon-bedrock) for the IAM details.
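
The permissions in that note can be written as an IAM policy document. This sketch prints one possible policy. The account ID is a placeholder, and the wildcard region on the foundation-model ARN is an assumption made because a `us.` inference profile can route to more than one region; narrow it to fit your own IAM rules.

```python
import json


def bedrock_policy(region: str, account_id: str) -> dict:
    """Hypothetical helper: IAM policy for the gateway's AWS principal."""
    return {
        "Version": "2012-10-17",
        "Statement": [
            {
                "Effect": "Allow",
                "Action": [
                    "bedrock:InvokeModel",
                    "bedrock:InvokeModelWithResponseStream",
                ],
                "Resource": [
                    f"arn:aws:bedrock:{region}:{account_id}:inference-profile/us.anthropic.*",
                    # Foundation-model ARNs carry no account ID.
                    # Assumption: allow any region the profile routes to.
                    "arn:aws:bedrock:*::foundation-model/anthropic.*",
                ],
            }
        ],
    }


# 111122223333 is a placeholder account ID.
print(json.dumps(bedrock_policy("us-east-1", "111122223333"), indent=2))
```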

**4. Run it**

Build a container image around the `claude` binary that meets the [image requirements](/docs/en/claude-apps-gateway-deploy#container-image), then run it alongside Postgres. The Compose file references the image as `registry.example.com/claude-gateway:<version>`; substitute your own registry and image tag:

```yaml docker-compose.yaml
services:
  gateway:
    image: registry.example.com/claude-gateway:<version>
    ports: ["8080:8080"]
    volumes: ["./gateway.yaml:/etc/claude/gateway.yaml:ro"]
    environment:
      OIDC_CLIENT_SECRET: ${OIDC_CLIENT_SECRET}
      GATEWAY_JWT_SECRET: ${GATEWAY_JWT_SECRET}
      GATEWAY_POSTGRES_URL: postgres://gw:pw@postgres/gateway
      # AWS credentials: in production, omit these and use an instance
      # role. For local Compose testing, pass through your own:
      AWS_ACCESS_KEY_ID: ${AWS_ACCESS_KEY_ID}
      AWS_SECRET_ACCESS_KEY: ${AWS_SECRET_ACCESS_KEY}
      AWS_SESSION_TOKEN: ${AWS_SESSION_TOKEN}
    depends_on:
      postgres:
        condition: service_healthy
  postgres:
    image: postgres:16-alpine
    environment: { POSTGRES_USER: gw, POSTGRES_PASSWORD: pw, POSTGRES_DB: gateway }
    healthcheck:
      test: ["CMD-SHELL", "pg_isready -U gw"]
      interval: 5s
    volumes: ["pgdata:/var/lib/postgresql/data"]
volumes: { pgdata: }
```

When the gateway starts on a fresh database, you should see these lines on stderr in order, with a startup banner between the migration and listening lines:

```text
{"ts":"2026-06-10T17:03:21.114Z","evt":"config.load","path":"/etc/claude/gateway.yaml","sha256":"…"}
[gateway] 2026-06-10T17:03:21.395Z info waiting for migration lock (another replica may be migrating; check pg_locks for key 6775156 if this persists)
[gateway] 2026-06-10T17:03:21.408Z info migration 1 applied
…
[gateway] 2026-06-10T17:03:21.431Z info migration 8 applied
[gateway] 2026-06-10T17:03:21.512Z info claude gateway listening on http://0.0.0.0:8080
```

With this config, the gateway serves any client address. To limit which addresses it serves, set [`access_control`](/docs/en/claude-apps-gateway-config#http-tuning).

If boot exits before the `claude gateway listening on` line, the last line of stderr names the problem. See [Boot and database errors](/docs/en/claude-apps-gateway-deploy#boot-and-database-errors) for fixes.
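
A deployment script can apply the same rule to captured stderr: look for the listening line, and report the last line if it never appeared. This is a minimal sketch; `boot_status` is a hypothetical helper, and it assumes the log text matches the sample output shown for a fresh database.

```python
READY_MARKER = "claude gateway listening on"


def boot_status(stderr: str) -> tuple[bool, str]:
    """Return (True, listening line) or (False, last non-empty line)."""
    lines = [line for line in stderr.splitlines() if line.strip()]
    for line in lines:
        if READY_MARKER in line:
            return True, line
    return False, (lines[-1] if lines else "(no output)")


log = (
    "[gateway] 2026-06-10T17:03:21.431Z info migration 8 applied\n"
    "[gateway] 2026-06-10T17:03:21.512Z info claude gateway listening on http://0.0.0.0:8080\n"
)
ready, detail = boot_status(log)
print(ready)  # True
```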

If you already have a TLS-terminating ingress, skip Compose and run the binary directly with `claude gateway --config gateway.yaml`. Set `public_url` to the ingress origin and bind `listen` to a loopback or cluster-internal address.

**5. Verify the auth surface**

Three checks confirm the gateway can authenticate a real user before you share it with a developer.

The examples use the gateway's public URL. For the local Compose setup without an ingress, make these changes:

* Set `public_url: http://localhost:8080` in `gateway.yaml` and restart the gateway. The third check's links come from this value.
* Add `http://localhost:8080/oauth/callback` as a second redirect URI on the OAuth client from step 1.
* Substitute `http://localhost:8080` for the public URL in the first two checks.

In Windows PowerShell, run `curl.exe`; the bare `curl` is an alias for `Invoke-WebRequest` and rejects these flags.

First, fetch the discovery document, which confirms the gateway is up, the config is valid, and all boot checks passed:

```bash
curl -s https://claude-gateway.internal.example.com/.well-known/oauth-authorization-server | jq
```

```json
{
  "issuer": "https://claude-gateway.internal.example.com",
  "device_authorization_endpoint": "…/oauth/device_authorization",
  "token_endpoint": "…/oauth/token",
  "grant_types_supported": ["urn:ietf:params:oauth:grant-type:device_code", "refresh_token"]
}
```

The response includes additional fields, such as `response_types_supported` and `scopes_supported`.

Second, request a device authorization, which confirms the device sign-in flow works and Postgres is reachable and writable:

```bash
curl -s -X POST https://claude-gateway.internal.example.com/oauth/device_authorization | jq
```

```json
{
  "device_code": "…",
  "user_code": "WDJB-MJHT",
  "verification_uri": "https://claude-gateway.internal.example.com/device",
  "verification_uri_complete": "https://claude-gateway.internal.example.com/device?user_code=WDJB-MJHT",
  "expires_in": 600,
  "interval": 5
}
```

Third, test the browser leg by opening `verification_uri_complete` in a browser and confirming the code. You should be redirected to your IdP's sign-in page, and after signing in, land back on the gateway with a signed-in confirmation.

Use the first failing check to locate the problem:

* **First check fails**: boot didn't complete; check stderr
* **Second check fails**: Postgres isn't reachable from the gateway or the role can't write; check the connection string and grants
* **Third check doesn't reach the IdP**: check that the IdP's redirect URI matches `https://<gateway>/oauth/callback` exactly
* **Third check reaches the IdP but bounces back with an error**: read the gateway's audit log for the reason, such as `email domain not allowed`
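
The first two checks are easy to automate; the third needs a person at a browser. This sketch runs the two requests in order, stops at the first failure, and otherwise returns the link for the browser check. The paths and response fields come from the examples in this step, while the function names and the 10-second timeout are assumptions.

```python
import json
from urllib.request import Request, urlopen


def http_json(method: str, url: str) -> dict:
    """Send a request with no payload and parse the JSON response."""
    data = b"" if method == "POST" else None
    # Assumption: 10 seconds is long enough for a healthy gateway.
    with urlopen(Request(url, data=data, method=method), timeout=10) as response:
        return json.load(response)


def verify_gateway(base_url: str, fetch=http_json) -> str:
    """Return the first failure, or the link to open for the third check."""
    # OSError covers connection and HTTP errors; ValueError covers invalid JSON.
    try:
        fetch("GET", f"{base_url}/.well-known/oauth-authorization-server")
    except (OSError, ValueError) as exc:
        return f"first check failed ({exc}): check stderr"
    try:
        device = fetch("POST", f"{base_url}/oauth/device_authorization")
    except (OSError, ValueError) as exc:
        return f"second check failed ({exc}): check the Postgres connection string and grants"
    return f"third check: open {device['verification_uri_complete']}"
```

Call it as `print(verify_gateway("https://claude-gateway.internal.example.com"))` with your own URL. The sample response expires the device code after 600 seconds, so open the link promptly.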

**6. Log a developer in**

On a developer machine, add the three keys from [Set the gateway URL](#set-the-gateway-url) to the [managed settings file](/docs/en/managed-settings#delivery-mechanisms), with `forceLoginGatewayUrl` set to your gateway's `public_url` value. Then run `/login` in a Claude Code session, press Enter on the **Cloud gateway** screen, and complete the browser sign-in.

Send a prompt to test the upstream. Instance credentials for Amazon Bedrock and Google Cloud's Agent Platform resolve on the first request, so a successful sign-in alone doesn't confirm that they work.

## Connect developers

Developers connect from their own laptops with one browser sign-in, using their corporate work account. They don't need a claude.ai account, an API key, or a subscription, because requests to the model go through the gateway using the organization's upstream credential.

The CLI fingerprints the gateway's TLS leaf certificate on first connect and pins it per hostname. It checks that pin again during sign-in, on silent session refreshes, and on managed-settings fetches, while inference requests use standard TLS validation without the pin. Requests routed through an HTTPS proxy skip the pin check, so add the gateway host to `NO_PROXY` to keep them direct.

Publish the expected SHA-256 fingerprint alongside the gateway URL so developers have something to compare against. The `/login` prompt shows the first 16 characters of the fingerprint as lowercase hexadecimal with no colons. To print the full fingerprint in that form from the certificate file, run:

```bash
openssl x509 -noout -fingerprint -sha256 -in cert.pem | cut -d= -f2 | tr -d : | tr 'A-F' 'a-f'
```

Before you rotate or renew the certificate, publish the new fingerprint beside the current one. After the certificate changes, developers signed in through `/login` must run `/login` again and accept the trust prompt. If your gateway policy includes [settings that need approval](/docs/en/server-managed-settings#security-approval-dialogs), the developer also [sees that approval dialog again](/docs/en/server-managed-settings#approval-memory) after accepting the new certificate.
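
During a rotation, the 16 characters in the prompt should match one of the fingerprints you published. This sketch computes the fingerprint in the same form as the `openssl` command and makes that comparison. The helper names are hypothetical, and it assumes the leaf certificate comes first in the PEM file.

```python
import hashlib
import ssl

BEGIN = "-----BEGIN CERTIFICATE-----"
END = "-----END CERTIFICATE-----"


def fingerprint(pem_text: str) -> str:
    """SHA-256 of the first certificate, as lowercase hex with no colons."""
    # Assumption: the leaf certificate is the first one in the file.
    start = pem_text.index(BEGIN)
    stop = pem_text.index(END, start) + len(END)
    der = ssl.PEM_cert_to_DER_cert(pem_text[start:stop])
    return hashlib.sha256(der).hexdigest()


def prompt_matches(shown: str, published: list[str]) -> bool:
    """Compare the prompt's 16 characters with each published fingerprint."""
    return len(shown) == 16 and any(fp[:16] == shown for fp in published)
```

For example, `fingerprint(open("cert.pem").read())` returns the full value to publish.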

Once the developer signs in, the [model picker](/docs/en/model-config) shows the models in their `availableModels` allowlist. Managed settings apply at startup and refresh hourly, and telemetry routes to your collector.

Sessions refresh silently before `ttl_hours` expiry. When a refresh fails after IdP deprovisioning, Claude Code prompts the developer to log in again.

### Set the gateway URL

Three keys go in the per-OS [managed settings file](/docs/en/managed-settings#delivery-mechanisms) you deploy via MDM or directly on disk. For a machine with no managed settings, see [Set the gateway URL in user settings](#set-the-gateway-url-in-user-settings) instead.

`forceLoginMethod` and `forceLoginGatewayUrl` open `/login` directly on the **Cloud gateway** screen with the URL filled in. `parentSettingsBehavior: "merge"` lets Claude Desktop deliver the gateway's egress allowlist to the Claude Code sessions it launches, as explained in [Deliver policy to Claude Desktop sessions](#deliver-policy-to-claude-desktop-sessions). Together, the keys look like this:

```json
{
  "forceLoginMethod": "gateway",
  "forceLoginGatewayUrl": "https://claude-gateway.internal.example.com",
  "parentSettingsBehavior": "merge"
}
```

The developer presses Enter to connect. The [first-connect TLS fingerprint prompt](#connect-developers) still appears. Once the file is on a machine, a developer who hasn't completed the gateway sign-in sees one of the messages described under [Administrator policy requires a Cloud gateway sign-in](/docs/en/errors#administrator-policy-requires-a-cloud-gateway-sign-in). Developers who select a cloud provider through an environment variable such as `CLAUDE_CODE_USE_BEDROCK` don't need the gateway sign-in.

The terminal's login picker has no gateway option. In managed settings, `forceLoginMethod` without a URL leaves the developer at a "Contact your IT administrator" message. Put the login keys in the file you push to machines, because the gateway's `managed.policies[].cli` block only reaches clients that are already connected.
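
If you already push a managed settings file, add the three keys together and keep the settings it holds. This is a minimal sketch for the build step that produces that file; `add_login_keys` is a hypothetical helper, and it assumes the file is plain JSON with an object at the top level.

```python
import json
from pathlib import Path


def add_login_keys(path: Path, gateway_url: str) -> dict:
    """Write the three gateway keys into a settings file, keeping other keys."""
    # Assumption: an existing file is plain JSON with a top-level object.
    settings = json.loads(path.read_text(encoding="utf-8")) if path.exists() else {}
    settings.update(
        {
            # The method and URL are always set together.
            "forceLoginMethod": "gateway",
            "forceLoginGatewayUrl": gateway_url,
            "parentSettingsBehavior": "merge",
        }
    )
    path.write_text(json.dumps(settings, indent=2) + "\n", encoding="utf-8")
    return settings
```

For example, run `add_login_keys(Path("managed-settings.json"), "https://claude-gateway.internal.example.com")` on a staging copy before you distribute it.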

#### Set the gateway URL in user settings

On machines with no managed settings, have each developer add `forceLoginMethod` and `forceLoginGatewayUrl` to their own user settings file, `~/.claude/settings.json`. This requires Claude Code v2.1.295 or later on the developer machine. This example names a gateway at `claude-gateway.internal.example.com`:

```json
{
  "forceLoginMethod": "gateway",
  "forceLoginGatewayUrl": "https://claude-gateway.internal.example.com"
}
```

When the developer runs `/login` at the Claude Code prompt, the **Cloud gateway** screen opens on that address and they press Enter to connect. The [first-connect TLS fingerprint prompt](#connect-developers) still appears.

These limits apply to keys set in user settings:

* **User settings only**: Claude Code reads the two keys from `~/.claude/settings.json`, not from a project's `.claude/settings.json` or `.claude/settings.local.json`.
* **Managed settings turn them off**: once an administrator's settings reach the machine through a managed settings file, a macOS plist or Windows HKLM policy, or a [policy helper](/docs/en/settings-reference#policyhelper), Claude Code ignores a gateway named in user settings.
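
When a developer reports that `/login` ignores the gateway in their user settings, these conditions are the ones to check. The sketch below models them as one function for troubleshooting; it isn't Claude Code's logic, and the function and parameter names are hypothetical.

```python
from typing import Optional

MINIMUM_VERSION = (2, 1, 295)


def user_gateway(
    user_settings: dict, version: tuple[int, int, int], has_managed_settings: bool
) -> Optional[str]:
    """Return the gateway URL from ~/.claude/settings.json if it takes effect."""
    if version < MINIMUM_VERSION:
        return None  # the machine needs v2.1.295 or later
    if has_managed_settings:
        return None  # file, plist, HKLM policy, or policy helper is present
    if user_settings.get("forceLoginMethod") != "gateway":
        return None
    return user_settings.get("forceLoginGatewayUrl")
```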

### Allow a gateway on public address space you own

Some organizations number their internal network from a public IPv4 block they own, such as a carrier's own address space or a legacy `/8`, so their gateway has no private address. List those blocks in the `gatewayInternalNetworks` managed setting. `/login` then accepts a gateway inside a listed block when the developer's machine connects to it from an address inside the same block. This requires Claude Code v2.1.268 or later on the developer machine; earlier versions ignore the key and apply the private-address rule.

> [!WARNING]
>
> `gatewayInternalNetworks` is for internal networks that happen to be numbered from public address space. It doesn't make it safe to expose a gateway to the internet: a trusted gateway can push settings that run commands on developer machines.
>
> Keep the gateway unreachable from outside your network with your firewall or load balancer rules. Set the gateway's [`access_control.allow_cidrs`](/docs/en/claude-apps-gateway-config#http-tuning) to the same blocks you declare here. If a load balancer or ingress [belongs in `listen.trusted_proxies`](/docs/en/claude-apps-gateway-config#listen), list it there as well, because the gateway otherwise matches `allow_cidrs` against the frontend's own address rather than the developer's.

Add the key to the same managed settings source as the login keys: the managed settings file, MDM profile, or registry policy. Claude Code ignores it in user, project, and server-managed settings.

This example declares one block. Replace `203.0.113.0/24` with your own block, because it's a documentation range and Claude Code refuses those.

```json
{
  "gatewayInternalNetworks": ["203.0.113.0/24"]
}
```

Claude Code validates the list at `/login` before it contacts any gateway:

* Each entry is an IPv4 block written as its first address and a prefix from `/8` to `/32`.
* The list holds at most four blocks, and no two overlap.
* No block overlaps private address space: `10.0.0.0/8`, `172.16.0.0/12`, `192.168.0.0/16`, `127.0.0.0/8`, `169.254.0.0/16`, and `100.64.0.0/10`. `/login` already accepts a gateway there without this key.
* No block overlaps space that is never an organization's network: `198.18.0.0/15` and `192.0.0.0/24`, which VPN and NAT64 clients hold as local addresses; the documentation ranges `192.0.2.0/24`, `198.51.100.0/24`, and `203.0.113.0/24`; and the reserved ranges `0.0.0.0/8`, `192.88.99.0/24`, and multicast `224.0.0.0/4`. You can declare blocks inside `240.0.0.0/4`, which some large networks use as internal unicast space.

Blocks from `managed-settings.json` and its `managed-settings.d/` drop-in files combine into one list, and these limits apply to the combined list. To narrow a block, replace its entry rather than add a second, overlapping one in a drop-in; `/login` refuses the overlap.

If an entry breaks a rule, or the value isn't a list of strings, Claude Code refuses new gateway sign-ins on that machine. Try the value on one machine before you deploy it. Claude Code also lists a wrongly typed value among the [invalid managed settings it reports](/docs/en/managed-settings#keys-that-fail-closed).
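
Because one bad entry blocks new sign-ins, a lint step in your settings pipeline can catch mistakes early. This sketch encodes the rules listed in this section; it approximates Claude Code's validation and doesn't replace the one-machine test. The function name and messages are hypothetical. Pass it the combined list, drop-in files included.

```python
import ipaddress
from itertools import combinations

MAX_BLOCKS = 4
FORBIDDEN = [
    ipaddress.IPv4Network(block)
    for block in (
        "10.0.0.0/8", "172.16.0.0/12", "192.168.0.0/16",      # private
        "127.0.0.0/8", "169.254.0.0/16", "100.64.0.0/10",     # private
        "198.18.0.0/15", "192.0.0.0/24",                      # VPN and NAT64 local
        "192.0.2.0/24", "198.51.100.0/24", "203.0.113.0/24",  # documentation
        "0.0.0.0/8", "192.88.99.0/24", "224.0.0.0/4",         # reserved, multicast
    )
]


def lint_internal_networks(value) -> list[str]:
    """Return one message per broken rule; an empty list means none were found."""
    if not isinstance(value, list) or not all(isinstance(v, str) for v in value):
        return ["value must be a list of strings"]

    errors = [f"more than {MAX_BLOCKS} blocks"] if len(value) > MAX_BLOCKS else []
    networks = []
    for entry in value:
        if not entry.partition("/")[2].isdigit():
            errors.append(f"{entry} needs a numeric prefix")
            continue
        try:
            # Strict mode (the default) rejects an address that isn't the block's first.
            network = ipaddress.IPv4Network(entry)
        except ValueError as exc:
            errors.append(str(exc))
            continue
        if network.prefixlen < 8:
            errors.append(f"{entry} is wider than /8")
        errors += [f"{entry} overlaps {f}" for f in FORBIDDEN if network.overlaps(f)]
        networks.append(network)

    errors += [f"{a} overlaps {b}" for a, b in combinations(networks, 2) if a.overlaps(b)]
    return errors


print(lint_internal_networks(["203.0.113.0/24"]))
# ['203.0.113.0/24 overlaps 203.0.113.0/24']
```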

With a valid list, `/login` applies three checks to a gateway whose address is inside a listed block:

* Every address the gateway's hostname resolves to is inside that one block. Claude Code refuses a name that also has records outside it, private and IPv6 addresses included.
* The developer's machine connects from inside the same block. Claude Code refuses a machine behind NAT, inside a container or WSL2, or on a VPN whose address pool sits outside the block, and names the address the machine connected from.
* The connection is direct. If `HTTPS_PROXY` applies to the gateway host, `/login` refuses and names the `NO_PROXY` entry to add.

When all three pass, the [trust prompt](#connect-developers) adds a line naming the machine's address, the gateway's address, and the declared block that contains both.
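
To predict the result on a given machine, you can model the three checks directly. This is a sketch, not Claude Code's implementation. The function names and messages are hypothetical, and reading the machine's address from the local end of a TCP connection is an assumption.

```python
import ipaddress
import socket
from typing import Optional


def local_address(host: str, port: int = 443) -> str:
    """Assumption: the socket's local end is the address the machine connects from."""
    with socket.create_connection((host, port), timeout=5) as connection:
        return connection.getsockname()[0]


def refusal(
    block: str, gateway_addresses: list[str], machine_address: str, proxied: bool
) -> Optional[str]:
    """Return the first failed check, or None when all three pass."""
    network = ipaddress.ip_network(block)
    # An IPv6 address is never "in" an IPv4 network, so it counts as outside.
    outside = [a for a in gateway_addresses if ipaddress.ip_address(a) not in network]
    if outside:
        return f"gateway also resolves outside {block}: {', '.join(outside)}"
    if ipaddress.ip_address(machine_address) not in network:
        return f"machine connects from {machine_address}, outside {block}"
    if proxied:
        return "connection is proxied; add the gateway host to NO_PROXY"
    return None


# A machine behind NAT fails the second check (example addresses only).
print(refusal("240.0.0.0/8", ["240.0.0.10"], "192.168.1.20", proxied=False))
# machine connects from 192.168.1.20, outside 240.0.0.0/8
```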

The key changes nothing for other gateways: sign-in to one on a private address works as before, and sign-in to one on a public address outside every listed block is refused as before.

A declared block narrows who can sign in but doesn't prove where a machine is, so declare only address space your organization controls. A block shared with other tenants, such as a cloud provider's public range, lets anyone in it pass the same check.

### Send a short-lived token in an extra header

If a proxy in front of your gateway requires a short-lived token in an extra header, set the [`customHeadersHelper`](/docs/en/settings-reference#customheadershelper) settings key to a script that prints the header. Claude Code [reruns the script](/docs/en/settings-reference#when-the-customheadershelper-command-reruns) to refresh the token. This requires Claude Code v2.1.341 or later on the developer machine.

With this setup, Claude Code sends the header when it signs in, renews the sign-in, fetches settings, or calls a model. If a developer selects a cloud provider such as Amazon Bedrock, that provider also receives the header. Claude Desktop sessions [connected through `bootstrapUrl`](#connect-claude-desktop) don't send the header, so a proxy that requires it blocks them.

**1. Write the script**

On each developer machine, install an executable script that prints the header as JSON.

This example prints an `X-Workspace-Token` header, with `get-workspace-token` in place of the command that issues your token:

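```bash /usr/local/bin/gateway-headers.sh
#!/bin/sh
# Exit non-zero without printing a header if the token command fails.
token=$(get-workspace-token) || exit 1
# The token isn't JSON-escaped, so it must not contain quotes or backslashes.
printf '{"X-Workspace-Token": "%s"}\n' "$token"
```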

**2. Add the script to managed settings**

To send the header at sign-in, add the `customHeadersHelper` key to each [managed settings](/docs/en/managed-settings) file, macOS profile, or registry policy where you [set the gateway URL](#set-the-gateway-url):

```json managed-settings.json
{
  "forceLoginMethod": "gateway",
  "forceLoginGatewayUrl": "https://claude-gateway.internal.example.com",
  "parentSettingsBehavior": "merge",
  "customHeadersHelper": "/usr/local/bin/gateway-headers.sh"
}
```

**3. Exempt the browser sign-in and telemetry paths**

To keep browser sign-in and telemetry working, have your proxy accept these requests without the header:

* The browser's sign-in requests to `/device`, `/device/deny`, and `/oauth/callback`
* [Telemetry exports](/docs/en/claude-apps-gateway-config#telemetry) to `/v1/metrics`, `/v1/logs`, and `/v1/traces`
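
The syntax depends on your proxy, but the rule is the same everywhere: pass the exempt paths through and require a valid token on everything else. This sketch expresses that rule; `accept` and `token_is_valid` are hypothetical names, and exact path matching is an assumption.

```python
from collections.abc import Callable
from urllib.parse import urlsplit

EXEMPT_PATHS = {
    "/device", "/device/deny", "/oauth/callback",  # browser sign-in
    "/v1/metrics", "/v1/logs", "/v1/traces",       # telemetry exports
}


def accept(
    target: str, headers: dict[str, str], token_is_valid: Callable[[str], bool]
) -> bool:
    """Decide whether the proxy forwards the request to the gateway."""
    # Ignore the query string, as in /device?user_code=WDJB-MJHT.
    if urlsplit(target).path in EXEMPT_PATHS:
        return True
    # HTTP header names are case-insensitive.
    lowered = {name.lower(): value for name, value in headers.items()}
    token = lowered.get("x-workspace-token")
    return token is not None and token_is_valid(token)
```

Exact matching keeps the exemption narrow: a prefix rule on `/v1/` would exempt every path under it, not only telemetry.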

**4. Check the setup**

To confirm that your proxy accepts the header, run `/login` on a developer machine and send a prompt. If the proxy rejects a request, check the exempt paths and [whether the script failed](/docs/en/settings-reference#when-the-customheadershelper-command-fails).
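
To separate a script failure from a proxy rejection, run the script on its own and inspect its output. This sketch assumes the script should print a JSON object of string values, as the step 1 example does; the helper name and the 30-second timeout are also assumptions.

```python
import json
import subprocess


def header_names(command: list[str]) -> list[str]:
    """Run the helper script and return the header names it prints."""
    # check=True raises CalledProcessError on a non-zero exit status.
    result = subprocess.run(
        command, capture_output=True, text=True, timeout=30, check=True
    )
    headers = json.loads(result.stdout)
    # Assumption: the output is a flat object of string values.
    if not isinstance(headers, dict) or not all(
        isinstance(value, str) for value in headers.values()
    ):
        raise ValueError("expected a JSON object of string values")
    return sorted(headers)  # names only, so the token stays out of logs
```

Call it as `header_names(["/usr/local/bin/gateway-headers.sh"])`.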

### Deliver policy to Claude Desktop sessions

Claude Desktop runs its tabs on embedded Claude Code sessions and sends their model requests through the gateway. It passes policy to each of those sessions, built from the configuration the gateway serves it at `/user/bootstrap`. That configuration holds the model allowlist, disabled tools, and egress allowlist derived from the matched policy's `cli` or `code` block, plus the [`desktop` overlay](/docs/en/claude-apps-gateway-config#claude-desktop-overlay).

The block's other keys, such as hooks, `env`, and scoped permission rules like `Bash(npm *)`, reach clients that sign in through `/login`. Under `code`, they also reach the Code tab's session when the [conditions for the Code tab](/docs/en/claude-apps-gateway-config#apply-code-settings-in-the-code-tab) hold. They don't reach Cowork or Chat sessions.

#### Which machines need the opt-in

Machines that only run Claude Desktop need the `parentSettingsBehavior: "merge"` opt-in. Parent settings are the settings that an app, such as Claude Desktop, passes when it starts Claude Code. Without the opt-in, Claude Code [can ignore parent settings](/docs/en/managed-settings#let-an-embedding-host-add-policy) when an [admin source](/docs/en/managed-settings#how-claude-code-combines-managed-sources) supplies the machine's managed settings.

If Claude Code ignores parent settings, the effects include:

* A Code tab session under a [`cli` policy](/docs/en/claude-apps-gateway-config#choose-cli-or-code) loses the [egress allowlist](/docs/en/claude-apps-gateway-config#claude-desktop-overlay). With the opt-in, the allowlist limits shell commands where the [sandbox](/docs/en/sandboxing) runs. For `WebFetch`, it allows listed hosts and doesn't block others.
* Plugins already installed from user-added marketplaces can keep loading after you turn those marketplaces off in Claude Desktop's managed configuration.

On a machine with client-side managed settings, the opt-in depends on the session type:

* **Cowork sessions, and Code tab sessions under a [`cli` policy](/docs/en/claude-apps-gateway-config#choose-cli-or-code)**: set the opt-in. For a Code tab session over SSH, set it on the remote host.
* **Sessions that developers sign in to through `/login`**: you don't need the opt-in, because each session fetches its policy from the gateway.

Fleets whose [`policyHelper`](/docs/en/settings-reference#policyhelper) supplies managed settings can't use the opt-in: Claude Code doesn't merge parent settings on those fleets.
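
As a minimal sketch, assuming the machine has client-side managed settings, these cases reduce to one decision per session type. The names and return values are hypothetical labels, not settings values.

```typescript
// Hypothetical labels for illustration only.
// Assumes the machine has client-side managed settings.
type SessionKind = "login" | "cowork" | "codeTabUnderCli";
type OptInPlacement = "notNeeded" | "unavailable" | "remoteHost" | "localMachine";

function whereToSetOptIn(
  session: SessionKind,
  usesPolicyHelper: boolean,
  overSsh: boolean,
): OptInPlacement {
  // `/login` sessions fetch their policy from the gateway directly.
  if (session === "login") return "notNeeded";
  // policyHelper fleets don't merge parent settings.
  if (usesPolicyHelper) return "unavailable";
  // A Code tab session over SSH needs the opt-in on the remote host.
  if (session === "codeTabUnderCli" && overSsh) return "remoteHost";
  return "localMachine";
}

console.log(whereToSetOptIn("codeTabUnderCli", false, true)); // remoteHost
```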

#### Set the opt-in

Deploy the managed settings snippet from [Set the gateway URL](#set-the-gateway-url), mirror it to any client-side source that outranks the file, then verify.

**1. Deploy the opt-in in the managed settings file**

The [snippet above](#set-the-gateway-url) already includes `parentSettingsBehavior: "merge"`, so the file you push to machines carries it.

**2. Mirror the snippet to any source that outranks the file**

Claude Code reads `parentSettingsBehavior` only from the [selected source](/docs/en/managed-settings#which-managed-source-claude-code-uses). Adding any policy key to a source can make that source the selected one, so in a client-side source, mirror the whole snippet rather than `parentSettingsBehavior` alone. [Client-side managed settings](/docs/en/claude-apps-gateway-config#client-side-managed-settings) covers fleets that deliver policy through Group Policy or configuration profiles.

A managed-preferences plist on macOS or an HKLM policy on Windows outranks the `managed-settings.json` file, and the gateway's own remote managed settings outrank both. On machines that sign in to the gateway, also set `parentSettingsBehavior` in the gateway policy's [`cli` or `code` block](/docs/en/claude-apps-gateway-config#managed).
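
The sketch below shows why an opt-in in the file alone can be shadowed. It selects the highest-ranked source holding a policy key, which is any key other than `wslInheritsWindowsSettings` and `managedSourcesBehavior`, and it leaves out the cases where Claude Code can select a lower-ranked source, such as when the higher one's policy keys are all invalid or set to `{}`. The source labels, helper names, and model name are hypothetical.

```typescript
// Hypothetical labels: "remote" is the gateway policy, "osPolicy" is the
// plist or HKLM policy, and "file" is managed-settings.json.
type SourceName = "remote" | "osPolicy" | "file";
type ManagedSources = Partial<Record<SourceName, Record<string, unknown>>>;

const PRECEDENCE: SourceName[] = ["remote", "osPolicy", "file"];
const CONTROL_KEYS = new Set(["wslInheritsWindowsSettings", "managedSourcesBehavior"]);

// A policy key is any key other than the two control keys.
function selectSource(sources: ManagedSources): SourceName | undefined {
  return PRECEDENCE.find((n) =>
    Object.keys(sources[n] ?? {}).some((key) => !CONTROL_KEYS.has(key)),
  );
}

// The opt-in counts only when the selected source carries it.
function mergeOptInApplies(sources: ManagedSources): boolean {
  const selected = selectSource(sources);
  return (
    selected !== undefined &&
    sources[selected]?.["parentSettingsBehavior"] === "merge"
  );
}

const fileOnly: ManagedSources = { file: { parentSettingsBehavior: "merge" } };
const shadowed: ManagedSources = {
  ...fileOnly,
  osPolicy: { availableModels: ["example-model"] }, // placeholder model name
};

console.log(mergeOptInApplies(fileOnly)); // true
console.log(mergeOptInApplies(shadowed)); // false
```

In the second case, one unrelated policy key in the OS policy is enough to hide the file's opt-in.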

**3. Check which source is selected**

On a machine that only runs Claude Desktop, call the Agent SDK's [`resolveSettings()`](/docs/en/agent-sdk/typescript#resolvesettings) and read `policyOrigin` on the `managed` entry in its `sources` list. The value names the selected client-side source, `plist`, `hklm`, or `file`, which is the source that must carry the snippet.
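
A minimal sketch of that check follows. It takes the `managed` entry from the `sources` list that `resolveSettings()` returns as input instead of calling the SDK. The helper name is hypothetical.

```typescript
// The only field this sketch reads from the `managed` entry.
interface ManagedEntryLike {
  policyOrigin?: string;
}

const SNIPPET_LOCATION: Record<string, string> = {
  plist: "macOS managed-preferences plist",
  hklm: "Windows HKLM policy",
  file: "managed-settings.json",
};

// Hypothetical helper: names the place that must carry the snippet.
function snippetLocation(managed: ManagedEntryLike | undefined): string | undefined {
  const policyOrigin = managed?.policyOrigin;
  return policyOrigin === undefined ? undefined : SNIPPET_LOCATION[policyOrigin];
}

// Sample input standing in for the `managed` entry of a real resolveSettings() result.
const sample = { policyOrigin: "hklm" };
console.log(snippetLocation(sample)); // Windows HKLM policy
```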

Cowork and Chat sessions don't fetch the gateway policy, so the gateway's block isn't the selected source for them.

A Code tab session fetches the gateway policy when the policy's settings are under `code` and the [conditions for the Code tab](/docs/en/claude-apps-gateway-config#apply-code-settings-in-the-code-tab) hold. The gateway's `code` settings are then the selected source for that session.

### Restrict parent settings

Once you deploy `parentSettingsBehavior: "merge"`, any host process that launches Claude Code can supply parent settings. That includes an Agent SDK application or an IDE extension, not only Claude Desktop.

Claude Code filters parent settings against an allowlist of restrictive keys, but some allowed keys can grant access rather than restrict it. Unless you set the `allowManaged*Only` locks, permission allow rules and sandbox allowlists supplied by the host still apply. Your policy's deny and ask rules stay in force either way; [they're evaluated before any allow rule](/docs/en/permissions#manage-permissions).
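
This sketch models how `allowManagedPermissionRulesOnly` changes the outcome for a host-supplied allow rule. It assumes exact string matching in place of real rule patterns and checks deny before ask. The function name, the `noRule` result, and the sample rules are hypothetical.

```typescript
// Simplified model: exact matches stand in for real permission patterns.
type Decision = "deny" | "ask" | "allow" | "noRule";
interface ManagedRules {
  deny: string[];
  ask: string[];
  allow: string[];
}

function decide(
  action: string,
  managed: ManagedRules,
  parentAllow: string[],
  managedRulesOnly: boolean,
): Decision {
  // Managed deny and ask rules win whether or not the lock is set.
  if (managed.deny.includes(action)) return "deny";
  if (managed.ask.includes(action)) return "ask";
  // The lock drops allow rules that the host supplies.
  const allow = managedRulesOnly ? managed.allow : [...managed.allow, ...parentAllow];
  return allow.includes(action) ? "allow" : "noRule";
}

// Hypothetical sample rules.
const rules: ManagedRules = { deny: ["WebFetch"], ask: [], allow: [] };
const hostAllow = ["WebFetch", "Bash(npm test)"];

console.log(decide("WebFetch", rules, hostAllow, false)); // deny
console.log(decide("Bash(npm test)", rules, hostAllow, false)); // allow
console.log(decide("Bash(npm test)", rules, hostAllow, true)); // noRule
```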

Claude Code forwards parent-supplied [`sandbox.credentials`](/docs/en/settings-reference#sandbox-credentials) entries in stripped form:

* **`deny` entries**: forwarded with only their `path` or `name` and the mode.
* **File entries with [`mode: mask`](/docs/en/sandboxing#mask-credential-files)**: forwarded sentinel-only, as a whole-file mask whose `injectHosts` is the empty list, so the proxy never substitutes the real value for a parent-supplied entry on any platform. All structured-masking fields are dropped too, so a parent-supplied extract pattern can't displace a stricter mask another source sets for the same path.
* **`envVars` entries with `mode: mask`**: not forwarded. `deny` is the only restriction the parent channel can express through `envVars` entries.
* **[`awsPairs` and `sigv4`](/docs/en/sandboxing#re-sign-aws-requests)**: forwarded restriction-only. From `sigv4`, only `deny` values are kept, and a parent that defines a `sigv4` block at all pins all three request forms, `streaming`, `presigned`, and `sigv4a`, to `deny`. An `awsPairs` pair is never forwarded in a form that can re-sign; a pair that names one of the conventional AWS variables is replaced by an inert entry that keeps the automatic pairing of `AWS_ACCESS_KEY_ID`, `AWS_SECRET_ACCESS_KEY`, and `AWS_SESSION_TOKEN` suppressed.
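
The stripping rules above can be sketched as a single transform. This is a model, not Claude Code's filter: the type and function names and the sample values are placeholders, and it leaves out `awsPairs`.

```typescript
type CredMode = "deny" | "mask";
// `extract` is the only structured-masking field this sketch models.
interface CredFile { path: string; mode: CredMode; injectHosts?: string[]; extract?: string }
interface CredEnv { name: string; mode: CredMode; injectHosts?: string[] }
interface ParentCreds {
  files?: CredFile[];
  envVars?: CredEnv[];
  sigv4?: Record<string, string>;
}

function stripParentCreds(input: ParentCreds): ParentCreds {
  // Deny keeps path and mode; mask becomes a whole-file mask with no inject hosts.
  const files = (input.files ?? []).map((e): CredFile =>
    e.mode === "deny"
      ? { path: e.path, mode: "deny" }
      : { path: e.path, mode: "mask", injectHosts: [] },
  );
  // Only deny entries survive for environment variables.
  const envVars = (input.envVars ?? [])
    .filter((e) => e.mode === "deny")
    .map((e): CredEnv => ({ name: e.name, mode: "deny" }));

  const out: ParentCreds = { files, envVars };
  // Any sigv4 block pins all three request forms to deny.
  if (input.sigv4 !== undefined) {
    out.sigv4 = { streaming: "deny", presigned: "deny", sigv4a: "deny" };
  }
  return out;
}

// Hypothetical sample entries.
const stripped = stripParentCreds({
  files: [{ path: "~/.example", mode: "mask", injectHosts: ["api.example.com"], extract: "token" }],
  envVars: [{ name: "EXAMPLE_TOKEN", mode: "mask" }],
  sigv4: {},
});
console.log(JSON.stringify(stripped, null, 2));
```

Each branch builds a new object from a fixed set of fields, so a field the host adds can't pass through by accident.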

#### Deploy the locks

To keep parent settings as close to restriction-only as the filter supports, add all five `allowManaged*Only` locks, and the allowlists they govern, to the same sources as the merge opt-in:

```json
{
  "forceLoginMethod": "gateway",
  "forceLoginGatewayUrl": "https://claude-gateway.internal.example.com",
  "parentSettingsBehavior": "merge",
  "allowManagedPermissionRulesOnly": true,
  "allowManagedMcpServersOnly": true,
  "allowManagedHooksOnly": true,
  "allowedMcpServers": [{ "serverUrl": "https://mcp.internal.example.com/*" }],
  "sandbox": {
    "network": {
      "allowManagedDomainsOnly": true,
      "allowedDomains": ["github.com", "*.npmjs.org"]
    },
    "filesystem": {
      "allowManagedReadPathsOnly": true,
      "denyRead": ["~/"],
      "allowRead": ["~/projects"]
    }
  }
}
```

If you use an OS policy, such as an HKLM registry policy or a managed-preferences plist, put the whole snippet in both the policy and this file. By default, the policy [replaces the file for most keys](/docs/en/managed-settings#how-claude-code-combines-managed-sources). On Windows, Claude Code can use the file when it can't read the registry.

Mirror the locks, the allowlists, and the merge opt-in into your gateway policy's [`cli` or `code` key](/docs/en/claude-apps-gateway-config#choose-cli-or-code) too. For most keys, a client signed in to the gateway uses the gateway's remote managed settings over both the OS policy and the file. Keep this file deployed for clients that don't connect.
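
One way to keep the copies in sync is to derive the gateway copy from the file. The sketch below drops the login keys and keeps everything else. Dropping `forceLoginGatewayUrl` is an assumption, made because only the locks, allowlists, and merge opt-in need mirroring. The helper name is hypothetical.

```typescript
// forceLoginMethod and forceLoginOrgUUID stay out of the gateway's managed block.
// Dropping forceLoginGatewayUrl as well is an assumption of this sketch.
const LOGIN_KEYS = ["forceLoginMethod", "forceLoginGatewayUrl", "forceLoginOrgUUID"];

// Hypothetical helper: copies every top-level key except the login keys.
function toGatewayBlock(fileSettings: Record<string, unknown>): Record<string, unknown> {
  const block: Record<string, unknown> = {};
  for (const key of Object.keys(fileSettings)) {
    if (!LOGIN_KEYS.includes(key)) block[key] = fileSettings[key];
  }
  return block;
}

// A shortened copy of the managed settings file.
const gatewayBlock = toGatewayBlock({
  forceLoginMethod: "gateway",
  forceLoginGatewayUrl: "https://claude-gateway.internal.example.com",
  parentSettingsBehavior: "merge",
  allowManagedHooksOnly: true,
});
console.log(JSON.stringify(gatewayBlock));
// {"parentSettingsBehavior":"merge","allowManagedHooksOnly":true}
```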

#### Lock behavior across sources

Setting one lock doesn't restrict the others; each key is documented in the [settings reference](/docs/en/settings-reference#all-settings).

When you set locks in an admin source that ranks below the winning source, the two sandbox locks still apply, and `allowManagedPermissionRulesOnly` still blocks parent-supplied allow rules and `additionalDirectories`. On Claude Code v2.1.273 or later, the MCP server lock also applies from a lower-ranked source. While that lock is on, the managed `allowedMcpServers` list comes from the highest-priority admin source that sets one.

By default, two effects require the lock to be in the winning source: the hooks lock, and the effect of `allowManagedPermissionRulesOnly` on the developer's own rules. Under the `managedSourcesBehavior` merge opt-in described in [how Claude Code combines managed sources](/docs/en/managed-settings#how-claude-code-combines-managed-sources), Claude Code applies the strictest value any source sets for every lock. On [`policyHelper`](/docs/en/settings-reference#policyhelper) fleets, Claude Code reads the locks from the helper's output alone.
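
As a rough model, assuming Claude Code v2.1.273 or later, no `policyHelper`, and a lock turned on in at least one admin source, these rules look like the following. The effect labels and function name are hypothetical.

```typescript
// Hypothetical labels. allowManagedPermissionRulesOnly appears twice
// because its two effects follow different rules.
type LockEffect =
  | "sandboxDomains"
  | "sandboxReadPaths"
  | "mcpServers"
  | "parentPermissionRules"
  | "developerPermissionRules"
  | "hooks";

const NEEDS_WINNING_SOURCE: LockEffect[] = ["developerPermissionRules", "hooks"];

// Assumes v2.1.273 or later, no policyHelper, and the lock on in some admin source.
function lockApplies(
  effect: LockEffect,
  setInWinningSource: boolean,
  mergeManagedSources: boolean,
): boolean {
  return (
    setInWinningSource ||
    mergeManagedSources ||
    !NEEDS_WINNING_SOURCE.includes(effect)
  );
}

console.log(lockApplies("sandboxDomains", false, false)); // true
console.log(lockApplies("hooks", false, false)); // false
console.log(lockApplies("hooks", false, true)); // true
```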

Include your organization's allowlists next to the locks:

* **Network domains**: locking with an empty managed domain list blocks all sandboxed outbound traffic.
* **MCP servers**: the lock blocks servers only when a managed source or the parent-supplied settings include an `allowedMcpServers` list.
* **Read paths**: `allowRead` entries only re-allow paths that are otherwise denied, such as by a managed `denyRead` or the list of [credentials hidden by default](/docs/en/sandbox-reference#credentials-hidden-by-default).
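
A small pre-deployment check can catch a lock that ships without its list. This sketch inspects one settings object in isolation, so it can warn about a list that another source supplies. The function name and warning text are hypothetical.

```typescript
interface LockSettings {
  allowManagedMcpServersOnly?: boolean;
  allowedMcpServers?: unknown[];
  sandbox?: {
    network?: { allowManagedDomainsOnly?: boolean; allowedDomains?: string[] };
    filesystem?: { denyRead?: string[]; allowRead?: string[] };
  };
}

// Hypothetical lint. Assumes this object is the only source of each list.
function lintLocks(settings: LockSettings): string[] {
  const warnings: string[] = [];
  const network = settings.sandbox?.network;
  const filesystem = settings.sandbox?.filesystem;

  if (network?.allowManagedDomainsOnly && !network.allowedDomains?.length) {
    warnings.push("domain lock with no domains blocks all sandboxed outbound traffic");
  }
  if (settings.allowManagedMcpServersOnly && settings.allowedMcpServers === undefined) {
    warnings.push("MCP lock has no allowedMcpServers list in this source");
  }
  if (filesystem?.allowRead?.length && !filesystem.denyRead?.length) {
    warnings.push("allowRead has no denyRead in this source to re-allow from");
  }
  return warnings;
}

console.log(
  lintLocks({
    allowManagedMcpServersOnly: true,
    sandbox: { network: { allowManagedDomainsOnly: true, allowedDomains: [] } },
  }),
);
```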

#### Settings the locks don't cover

These parent-supplied settings pass the filter even with all five locks set:

* **`forceLoginOrgUUID`**: Claude Code honors a parent-supplied value when the managed settings it applies don't set an org UUID. When they do set one, it blocks the parent's value and Claude Code enforces it. Gateway sign-in doesn't check this key. If your fleet pins an Anthropic organization, see [Which managed source supplies login keys](/docs/en/managed-settings#which-managed-source-supplies-login-keys) for where to set `forceLoginOrgUUID`.
* **`allowedMcpServers`**: Claude Code honors a parent-supplied allowlist when no admin list is in force. `allowManagedMcpServersOnly` doesn't block it, because the lock enforces whichever list wins as the managed value, including a parent-supplied one when no admin source supplies a list. A list in the highest-priority admin source blocks the parent's and is the list Claude Code enforces, so set `allowedMcpServers` there, next to the lock. Before v2.1.223, a value for either key in any admin source blocked the parent's.
* **`availableModels`**: Claude Code honors a parent-supplied model list when the winning managed source doesn't set one. If your fleet restricts models, set `availableModels` in the winning source.
* **`allowedProviders`**: Claude Code honors a parent-supplied API provider allowlist when the winning managed source doesn't set one. If your fleet restricts which API providers developers can use, set `allowedProviders` in the winning source. Requires Claude Code v2.1.285 or later.
* **`strictKnownMarketplaces`**: Claude Code honors a parent-supplied plugin marketplace allowlist when the winning managed source doesn't set one. Claude Desktop 2.16120.0 or later sends one when its managed configuration turns user-added plugin marketplaces off. If your fleet restricts marketplaces, set `strictKnownMarketplaces` in the winning source. Requires Claude Code v2.1.282 or later.
* **`blockedMarketplaces`**: a parent-supplied marketplace blocklist passes and adds to any blocklist that a managed source sets, since a blocklist can only restrict further. Requires Claude Code v2.1.282 or later.
* **`strictPluginOnlyCustomization`**: this key passes the filter regardless of any lock, and it makes Claude Code ignore the developer's own customization, including protective hooks. No lock blocks it.

If you set `managedSourcesBehavior` to `"merge"`, check [which source's value applies for each kind of key](/docs/en/settings-reference#managedsourcesbehavior).
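
To see which allowlists a host could still supply, you can check the winning source for unset keys. This sketch assumes one object represents the winning source and that you don't merge managed sources. It leaves out `forceLoginOrgUUID`, which has its own source rules. The helper name is hypothetical.

```typescript
// Allowlists where a parent value applies when the winning source sets none.
const PARENT_FILLABLE_KEYS = [
  "allowedMcpServers",
  "availableModels",
  "allowedProviders",
  "strictKnownMarketplaces",
];

// Hypothetical helper. Assumes `winning` is the only admin source.
function keysParentCanSupply(winning: Record<string, unknown>): string[] {
  return PARENT_FILLABLE_KEYS.filter((key) => winning[key] === undefined);
}

const openKeys = keysParentCanSupply({
  allowManagedMcpServersOnly: true,
  allowedMcpServers: [{ serverUrl: "https://mcp.internal.example.com/*" }],
});
console.log(openKeys.join(", "));
// availableModels, allowedProviders, strictKnownMarketplaces
```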

#### How hook and skill keys in parent settings take effect

Keys your application passes in the Agent SDK's [`managedSettings`](/docs/en/agent-sdk/typescript#options) option are parent settings. On a machine where an administrator deploys managed settings, Claude Code can ignore parent settings unless the administrator [lets an embedding host add policy](/docs/en/managed-settings#let-an-embedding-host-add-policy).

If you pass [`disableAllHooks: true`](/docs/en/settings-reference#disableallhooks) in `managedSettings`, some hooks stop and others keep running:

* **Hooks that stop**: user, project, and local hooks, plus hooks declared in agent frontmatter or in the SDK's [`settings` option](/docs/en/agent-sdk/typescript#options).
* **Hooks that keep running**: your application's [SDK hook callbacks](/docs/en/agent-sdk/hooks) and an administrator's hooks from managed settings. Your application can't turn the administrator's hooks off.

The other hook and skill keys behave as follows:

| What you pass | What happens |
| :- | :- |
| `hooks`, or `allowedHttpHookUrls` or `httpHookAllowedEnvVars` with entries | Claude Code ignores the key. Use the SDK `settings` option instead. |
| `allowedHttpHookUrls: []` | Takes effect unless the administrator defines `hooks` or enables a plugin. No HTTP hook runs, except for URLs another settings source lists. |
| `httpHookAllowedEnvVars: []` | Takes effect unless the administrator defines `hooks` or enables a plugin. HTTP hook headers can include only environment variables another settings source lists. |
| [`disableSkillShellExecution: true`](/docs/en/settings-reference#disableskillshellexecution) | Takes effect. |

Passing these keys in `managedSettings` requires Claude Code v2.1.309 or later, or TypeScript Agent SDK v0.3.309 or later.
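
The table's rules can be sketched as a check an application might run before it passes `managedSettings`. It assumes Claude Code is applying parent settings on the machine. The function name and its third parameter are hypothetical.

```typescript
type ParentKey =
  | "hooks"
  | "allowedHttpHookUrls"
  | "httpHookAllowedEnvVars"
  | "disableSkillShellExecution";

// Hypothetical helper. Assumes parent settings aren't ignored on this machine.
function takesEffect(
  key: ParentKey,
  value: unknown,
  adminDefinesHooksOrPlugin: boolean,
): boolean {
  switch (key) {
    case "hooks":
      return false;
    case "allowedHttpHookUrls":
    case "httpHookAllowedEnvVars":
      // Only the empty list counts, and only without admin hooks or plugins.
      return Array.isArray(value) && value.length === 0 && !adminDefinesHooksOrPlugin;
    case "disableSkillShellExecution":
      return value === true;
  }
}

console.log(takesEffect("allowedHttpHookUrls", [], false)); // true
console.log(takesEffect("allowedHttpHookUrls", ["https://hooks.example.com"], false)); // false
```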

### Connect Claude Desktop

[Claude Desktop](/docs/en/desktop) connects to the same gateway through a different MDM key: set `bootstrapUrl` in Claude Desktop's [managed configuration](https://claude.com/docs/third-party/claude-desktop/configuration) to `<listen.public_url>/user/bootstrap`, and opt the user's policy in with a `desktop` key. [Claude Desktop overlay](/docs/en/claude-apps-gateway-config#claude-desktop-overlay) covers both halves. Requires Claude Code v2.1.203 or later on the gateway server. Once connected, Claude Desktop sends model requests from every enabled tab through the gateway.
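
If you generate MDM payloads with a script, a minimal sketch for building the value looks like this. The helper name is hypothetical, the example host stands in for your `listen.public_url`, and the output shows only this one key, not a full managed configuration.

```typescript
// Hypothetical helper: appends the bootstrap path to listen.public_url.
function bootstrapUrl(publicUrl: string): string {
  // Trim trailing slashes so the path doesn't start with "//".
  return publicUrl.replace(/\/+$/, "") + "/user/bootstrap";
}

// Placeholder host; use your gateway's listen.public_url.
const desktopConfig = {
  bootstrapUrl: bootstrapUrl("https://claude-gateway.internal.example.com/"),
};
console.log(JSON.stringify(desktopConfig));
// {"bootstrapUrl":"https://claude-gateway.internal.example.com/user/bootstrap"}
```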

Claude Desktop signs the developer in through the gateway's identity provider with the same browser SSO step, then fetches its configuration from the gateway. Model access follows the same [per-group rules](/docs/en/claude-apps-gateway-config#managed) as the CLI. A developer who uses both the CLI and Claude Desktop signs in to each separately.

### CI pipelines and remote machines

Configure CI jobs against your provider directly, because gateway sign-in runs a browser device flow that a developer must approve. Deploy `forceLoginMethod` and `forceLoginGatewayUrl` to developer machines and leave them off CI runners. On a machine whose managed settings set them, a session that authenticates with `ANTHROPIC_API_KEY`, `ANTHROPIC_AUTH_TOKEN`, or `apiKeyHelper` [exits at startup](/docs/en/errors#administrator-policy-requires-a-cloud-gateway-sign-in).
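
A preflight step on a runner image could flag this combination before a job fails. The sketch below flags the runner when its managed settings set `forceLoginMethod` or `forceLoginOrgUUID`, the keys that block these credentials at startup. The function name and parameters are hypothetical, and you'd pass in the parsed managed settings and the job's environment.

```typescript
// Hypothetical preflight check for a CI runner.
function riskOfStartupExit(
  managed: Record<string, unknown>,
  env: Record<string, string | undefined>,
  usesApiKeyHelper: boolean,
): boolean {
  // Either key, with any value, blocks these credentials at startup.
  const blocksCredentials =
    "forceLoginMethod" in managed || "forceLoginOrgUUID" in managed;
  const usesConfiguredCredential =
    Boolean(env["ANTHROPIC_API_KEY"]) ||
    Boolean(env["ANTHROPIC_AUTH_TOKEN"]) ||
    usesApiKeyHelper;
  return blocksCredentials && usesConfiguredCredential;
}

console.log(
  riskOfStartupExit({ forceLoginMethod: "gateway" }, { ANTHROPIC_API_KEY: "placeholder" }, false),
); // true
console.log(riskOfStartupExit({}, { ANTHROPIC_API_KEY: "placeholder" }, false)); // false
```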

Once a developer has signed in, Claude Code sessions that start afterward and read the same [stored credentials](/docs/en/authentication#credential-management) use the gateway session, including `claude -p` runs and Agent SDK sessions. Claude Code applies the [gateway policy](/docs/en/claude-apps-gateway-config#managed) to each of them. Credentials are kept per operating system account and `CLAUDE_CONFIG_DIR` directory.

The device flow separates the polling CLI from the approving browser, so a remote development box with no display still works: the developer runs `/login` over SSH on the remote machine and opens the verification link in the browser on their laptop.

### What's enforced on developers

The following controls apply to sessions signed in through `/login`. The embedded sessions Claude Desktop launches get their policy as described in [Deliver policy to Claude Desktop sessions](#deliver-policy-to-claude-desktop-sessions), and the telemetry bullet says where their exports go.

* **Model access**: requests for models the policy doesn't grant return 400, and the `/model` picker is filtered to the policy's `availableModels` allowlist. This includes the model a session starts on before the developer picks one; see [Start sessions on a model the policy allows](/docs/en/claude-apps-gateway-config#start-sessions-on-a-model-the-policy-allows).
* **Telemetry destination**: in sessions signed in through `/login`, the CLI sends its OTLP/HTTP exports to the gateway rather than to a locally set `OTEL_EXPORTER_OTLP_ENDPOINT`, unless a policy [names your collector as the endpoint](/docs/en/claude-apps-gateway-config#export-directly-to-your-collector). The gateway relays the exports it receives to the destinations in [`telemetry.forward_to`](/docs/en/claude-apps-gateway-config#telemetry).
  * In the embedded sessions [Claude Desktop launches](#connect-claude-desktop), the CLI sends its exports to the configured `OTEL_EXPORTER_OTLP_ENDPOINT`. The CLI attaches the gateway session token to those exports only when that endpoint points at the gateway itself.
  * When a signal has no destination configured, the gateway accepts its exports and discards them.
  * If you already collect Claude Code telemetry directly, add your collector as a `forward_to` destination, or name it in a policy to skip the relay.
* **Credentials**: Claude Code authenticates model requests with the gateway token instead of [Anthropic profiles](/docs/en/authentication#anthropic-profiles-and-federation-credentials) or an earlier claude.ai login. For a configured `ANTHROPIC_API_KEY`, `ANTHROPIC_AUTH_TOKEN`, or `apiKeyHelper` credential, or an API key saved by an earlier Claude Console login, see [Administrator policy requires a Cloud gateway sign-in](/docs/en/errors#administrator-policy-requires-a-cloud-gateway-sign-in).
* **Managed settings**: the CLI applies the policy at the [managed settings tier](/docs/en/settings#settings-precedence) when it starts. It then applies changes on each hourly poll, apart from the [changes that apply only at the next launch](/docs/en/server-managed-settings#fetch-and-caching-behavior).
* **Startup with the gateway unreachable**: signed-in sessions exit at startup with an error.
* **Startup after the gateway ends the session**: see [Enforce fail-closed startup](/docs/en/server-managed-settings#enforce-fail-closed-startup) for the launches that open signed out of the gateway and the ones that exit when the gateway answers with a `401`.
* **Deprovisioning**: if the IdP refuses a disabled user's next refresh, their session expires within [`ttl_hours`](/docs/en/claude-apps-gateway-config#session).
* **Sign-out**: `/logout` deletes the gateway credential from the developer's machine.
  * When the gateway's discovery document advertises a `revocation_endpoint` on the gateway URL's own scheme, host, and port, `/logout` also sends the stored tokens to that endpoint so the gateway can end the session on its side. The request is best effort, so sign-out completes on the developer's machine whether or not the endpoint answers. The revocation requires Claude Code v2.1.275 or later on the developer's machine.
  * The gateway server in the `claude` binary doesn't advertise a `revocation_endpoint`, so signing out from it ends the session on the developer's machine only. To force sessions out server-side, see [JWT secret rotation](/docs/en/claude-apps-gateway-deploy#jwt-secret-rotation).
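
The sign-out condition on scheme, host, and port amounts to a same-origin check. The sketch below uses the standard `URL` class for that comparison, which is an assumption about how to express the rule and not the CLI's own code. The function name and the `/revoke` path are hypothetical.

```typescript
// Hypothetical helper modeling when `/logout` sends tokens for revocation.
function sendsRevocation(
  gatewayUrl: string,
  discovery: { revocation_endpoint?: string },
): boolean {
  if (!discovery.revocation_endpoint) return false;
  // URL.origin combines scheme, host, and port.
  return new URL(discovery.revocation_endpoint).origin === new URL(gatewayUrl).origin;
}

const gateway = "https://claude-gateway.internal.example.com";

// The /revoke path is a placeholder.
console.log(sendsRevocation(gateway, { revocation_endpoint: gateway + "/revoke" })); // true
console.log(sendsRevocation(gateway, { revocation_endpoint: gateway + ":8443/revoke" })); // false
console.log(sendsRevocation(gateway, {})); // false
```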

### What the organization can see

The organization's collector receives usage telemetry with the developer's identity, token counts, and model. The gateway doesn't log or store prompt or completion content. The organization [chooses for each destination](/docs/en/claude-apps-gateway-config#telemetry) whether to collect richer telemetry such as logs and traces, which can include prompts, responses, commands, and file paths.

## Availability and limitations

The table covers which Claude Code features work when developers connect through the gateway, and what the gateway server itself supports.

The gateway delivers the [`anthropic-beta`](https://platform.claude.com/docs/en/api/beta-headers) values the CLI sends to every upstream, so operators don't maintain a beta allowlist.

| Feature | Status | Notes |
| - | - | - |
| Inference forwarding to Amazon Bedrock, Claude Platform on AWS, Claude Models on Google Cloud (Anthropic managed), Google Cloud's Agent Platform, Microsoft Foundry, and the Anthropic API | Available | With per-upstream model translation and failover. Check the gateway version requirement before you add an [Amazon Bedrock Mantle](/docs/en/claude-apps-gateway-config#amazon-bedrock-mantle-endpoint), [Claude Platform on AWS](/docs/en/claude-apps-gateway-config#claude-platform-on-aws), or [Claude Models on Google Cloud (Anthropic managed)](/docs/en/claude-apps-gateway-config#claude-models-on-google-cloud-anthropic-managed) upstream. |
| 1M token context window | Available | Fable models, Sonnet 5 and later, Haiku 5.5, and Opus 4.7 and later run with the 1M window by default; see [Extended context](/docs/en/model-config#extended-context). The 1M default for the Fable and Opus models requires Claude Code v2.1.287 or later on the developer machine |
| Model access and managed settings by IdP group | Available | Model access is enforced server-side; managed settings are delivered per IdP group and applied by the CLI at the [managed settings tier](/docs/en/settings#settings-precedence) |
| Claude Desktop | Available with opt-in | Opt a policy in with a [`desktop` key](/docs/en/claude-apps-gateway-config#claude-desktop-overlay). Requires Claude Code v2.1.203 or later on the gateway server. |
| Telemetry fan-out (OTLP/HTTP) | Available | Identity-stamped per export; both protobuf and JSON encodings |
| OIDC identity providers | Available | Any OIDC-compliant IdP. See [Identity provider setup](/docs/en/claude-apps-gateway-deploy#identity-provider-setup) for per-IdP configuration |
| Per-user and per-group spend limits | Available | See [Spend limits](/docs/en/claude-apps-gateway-spend-limits) |
| Server-side web search | Not available | The CLI can't see which upstream provider the gateway routes to, so it can't verify web search support and disables WebSearch on gateway sessions |
| [Remote Control](/docs/en/remote-control) | Not available | The CLI shows [an error naming the gateway](/docs/en/errors#remote-control-requires-the-anthropic-api) |
| [`/design-sync`](/docs/en/commands#all-commands) | Not available | It needs claude.ai, which the CLI doesn't contact on gateway sessions |
| Features that need feature-flag fetching, such as `/import` and `claude import` | Not available | The CLI skips the flag fetch on gateway sessions. [Features that need feature-flag fetching](/docs/en/env-vars#features-that-need-feature-flag-fetching) lists what that turns off |
| Standard prompt caching | Available | The gateway forwards `cache_control` breakpoints to every upstream. [Where the cache lives](/docs/en/prompt-caching#where-the-cache-lives) covers which blocks the CLI marks |
| 1-hour cache TTL | Available with opt-in | The CLI uses the 5-minute TTL on gateway sessions by default. To request the 1-hour TTL, set it [in a policy](/docs/en/claude-apps-gateway-config#one-hour-prompt-cache). Set it only if your upstreams offer the 1-hour TTL for every model the gateway serves, because the request fails if an upstream rejects the TTL |
| Auto mode | Available | See [Auto mode on Bedrock, Agent Platform, or Foundry](/docs/en/permission-modes#enable-auto-mode-on-bedrock-agent-platform-or-foundry) for the supported models and the Claude Code versions that some of them need on the developer machine. Before v2.1.207, auto mode on gateway sessions required setting `CLAUDE_CODE_ENABLE_AUTO_MODE=1`, deliverable through the managed policy `env` block |
| Auto mode server-side checks | Available | The gateway forwards what the upstream needs to [check actions in auto mode](/docs/en/permission-modes#server-side-classifier-review) |
| First-party-only optimizations such as global cache scope and token-efficient tools | Not available | The CLI doesn't enable them on gateway sessions; see the beta-header note above |
| OTLP/gRPC | Not supported | OTLP over HTTP only |
| SAML, LDAP, and other non-OIDC auth | Not supported | OIDC only. Front with an OIDC bridge if needed |
| Multi-tenant (multiple OIDC issuers) | Not supported | One issuer per gateway. Run separate instances |
| Windows server | Not supported | Deploy on Linux. macOS for local development only |
| Helm chart | Not available | The gateway runs as a standard stateless Deployment; see the [deployment guide](/docs/en/claude-apps-gateway-deploy#kubernetes) |
| Admin UI | Spend limits only | In Claude Desktop 4.23118.0 or later [connected to the gateway](#connect-claude-desktop), members of [`admin.admin_groups`](/docs/en/claude-apps-gateway-config#admin) can manage spend limits. Other configuration is the YAML file; redeploy to change it |

## Next steps

To go beyond the quickstart's minimal config, try these next:

* Expand `gateway.yaml`, for example to add per-group RBAC, multi-upstream failover, or telemetry destinations. The [configuration reference](/docs/en/claude-apps-gateway-config) covers every option.
* Move from Compose to a production deployment on Kubernetes or Cloud Run, configure your IdP for production, and review the security model. The [deployment and operations guide](/docs/en/claude-apps-gateway-deploy) covers per-IdP setup, container image requirements, health probes, and troubleshooting.
* Put spend caps on individual developers or groups. [Spend limits](/docs/en/claude-apps-gateway-spend-limits) covers the admin API and how enforcement works.
* For a complete worked example on AWS, with ECS Fargate or EKS, Amazon RDS, and Secrets Manager, see [Deploy on AWS](/docs/en/claude-apps-gateway-on-aws).
* For a complete worked example on Google Cloud, with Cloud Run, Cloud SQL, and Secret Manager, see [Deploy on Google Cloud](/docs/en/claude-apps-gateway-on-gcp).