# Claude apps gateway configuration
Source: https://code.claude.com/docs/en/claude-apps-gateway-config

Reference for every gateway.yaml option: listener and TLS, OIDC, session, Postgres store, upstreams (Anthropic, Amazon Bedrock, Claude Platform on AWS, Claude Models on Google Cloud, Google Cloud's Agent Platform, and Microsoft Foundry), model routing, managed policies, and telemetry.

A Claude apps gateway deployment is configured by one YAML file, conventionally `gateway.yaml`. The file defines everything the gateway does: where it listens, how developers sign in, where inference goes, and which policies and telemetry apply. This page is the reference for every option in that file.

To write your first `gateway.yaml` file, start from the [quickstart](/docs/en/claude-apps-gateway#quickstart). To host the gateway on Kubernetes, Cloud Run, or your own platform, see the [deployment guide](/docs/en/claude-apps-gateway-deploy). Start the gateway with `claude gateway --config /path/to/gateway.yaml`; it reads the file once, at startup.

## File structure

A `gateway.yaml` file has five [required sections](#required-sections):

* [`listen`](#listen): bind address, public URL, TLS termination
* [`oidc`](#oidc): your identity provider (IdP), including issuer, client, claim mapping, and who may sign in
* [`session`](#session): the bearer tokens the gateway mints, with secret and lifetime
* [`store`](#store): PostgreSQL, for device grants and rate-limit counters
* [`upstreams`](#upstreams): where inference goes, whether Anthropic, Amazon Bedrock, Claude Platform on AWS, Claude Models on Google Cloud (Anthropic managed), Google Cloud's Agent Platform, or Microsoft Foundry

Every other section is [optional](#optional-sections), and an omitted section takes its defaults:

* [`login_notice`](#login_notice): a notice developers see when they sign in
* [`admin`](#admin): Admin API auth and retention for spend limits
* [`enforcement`](#enforcement): spend-limit fail-open or fail-closed behavior
* [`pricing`](#pricing): contracted rates and a multiplier for the spend meter and for the cost figures developers see
* [`models`](#models) and `auto_include_builtin_models`: admin-curated model list and per-upstream IDs
* [`managed`](#managed): managed settings policies by IdP group
* [`telemetry`](#telemetry): OTLP forwarding to your observability stack
* [`access_control`, `limits`, `timeouts`, `rate_limits`](#http-tuning): IP allow/deny, request size caps, upstream time-to-first-byte, and per-IP sign-in limits
* [`load_test_mode`](#load_test_mode): load testing the gateway without calling a model provider
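
A minimal sketch of a file with only the five required sections might look like this. It assumes an Anthropic API upstream and an IdP client that uses a client secret; the hostnames, client ID, and environment variable names other than `ANTHROPIC_API_KEY` are hypothetical.

```yaml theme={null}
# Hostnames, client ID, and most variable names below are hypothetical.
listen:
  public_url: https://claude-gateway.example.com   # required: host defaults to 0.0.0.0, not loopback
oidc:
  issuer: https://idp.example.com
  client_id: claude-gateway
  client_secret: ${OIDC_CLIENT_SECRET}
session:
  jwt_secret: ${GATEWAY_JWT_SECRET}
store:
  postgres_url: ${GATEWAY_POSTGRES_URL}
upstreams:
  - provider: anthropic
    auth:
      api_key: ${ANTHROPIC_API_KEY}
```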

## Secret expansion

Don't write secrets such as `client_secret`, `jwt_secret`, or `postgres_url` directly in `gateway.yaml`.

Use one of these forms to reference an environment variable or a file, which the gateway resolves at boot:

| Form | Resolves to | Use for |
| - | - | - |
| `${VAR}` | The environment variable `VAR`. Boot fails if undefined. | Container environment variables, AWS Secrets Manager via env injection |
| `${file:/path}` | Contents of the file at that absolute path, trimmed. The reference must be the field's entire value: unlike `${VAR}`, it isn't expanded inside a longer string, so for a database password set `store.password` rather than embedding it in `postgres_url`. | Kubernetes Secret volume mounts, Vault Agent, SOPS |
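
This sketch shows where each form fits, assuming a hypothetical `PG_HOST` variable, a database and user both named `gateway`, and a secret mounted at a hypothetical path.

```yaml theme={null}
store:
  # ${VAR} expands inside a longer string (PG_HOST is a hypothetical variable).
  postgres_url: postgres://gateway@${PG_HOST}:5432/gateway
  # ${file:...} must be the field's entire value (hypothetical mount path).
  password: ${file:/var/run/secrets/gateway/pg-password}
  # Not expanded, because the file reference sits inside a longer string:
  # postgres_url: postgres://gateway:${file:/var/run/secrets/gateway/pg-password}@db:5432/gateway
```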

## Required sections

Every `gateway.yaml` file needs these five sections.

### `listen`

The `listen` block controls where the gateway serves: the bind address and port, the externally visible origin, and optional TLS termination.

| Field | Required | Description |
| - | - | - |
| `host` | No | Bind address. Default `0.0.0.0`. |
| `port` | No | Bind port. Default `8080`. |
| `public_url` | Unless `host` is loopback | The externally visible `https://` origin, used to build the IdP `redirect_uri` and discovery metadata. Boot fails without it when `host` isn't a loopback address, because the gateway doesn't derive its own origin from client-spoofable `X-Forwarded-*` headers. Also required to enable [telemetry](#telemetry). |
| `tls.cert` / `tls.key` | No | PEM paths if the gateway terminates TLS itself |
| `trusted_proxies` | No | CIDRs or IPs of the frontends to trust. When set, the gateway trusts `X-Forwarded-For` only from these peers and records the real client IP for per-IP rate limiting and audit. |

List a frontend in `trusted_proxies` only if developers can't control the last `X-Forwarded-For` entry it passes on. A frontend that appends the address of each connection it receives qualifies; one that forwards the header exactly as developers send it doesn't. Never list an address or range that developers connect from.

If a proxy appends a port to an IPv6 address without brackets, turn off its port option. The gateway may read that `X-Forwarded-For` entry as a different address or not read it at all.
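
A minimal sketch for a gateway behind a load balancer, assuming the load balancer terminates TLS, appends each client's address to `X-Forwarded-For`, and sits in a subnet that no developer connects from. The hostname, subnet, and PEM paths are hypothetical.

```yaml theme={null}
listen:
  host: 0.0.0.0
  port: 8080
  public_url: https://claude-gateway.example.com   # hypothetical external origin
  trusted_proxies:
    - 10.20.0.0/24        # hypothetical subnet that holds only the load balancer
  # To terminate TLS in the gateway instead (hypothetical paths):
  # tls:
  #   cert: /etc/gateway/tls.crt
  #   key: /etc/gateway/tls.key
```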

### `oidc`

The `oidc` block connects the gateway to your identity provider (IdP) over OpenID Connect (OIDC) and decides who can sign in. For what to register on the IdP side, see [Identity provider setup](/docs/en/claude-apps-gateway-deploy#identity-provider-setup).

| Field | Required | Description |
| - | - | - |
| `issuer` | Yes | OIDC discovery base. Must serve discovery at `/.well-known/openid-configuration`. Use HTTPS in production; the gateway accepts an `http://` issuer. A loopback issuer such as `http://localhost:8081` is rejected by the [SSRF guard](/docs/en/claude-apps-gateway-deploy#ssrf-guard) unless `CLAUDE_GATEWAY_ALLOW_LOOPBACK=1` is set in the gateway's environment. |
| `client_id` | Yes | From your OAuth client registration |
| `client_secret` | Unless `token_endpoint_auth_method` is `private_key_jwt` | From your OAuth client registration. Leave it out when you use [certificate client authentication](#certificate-client-authentication). |
| `allowed_email_domains` | No | Reject id_tokens whose email isn't in one of these domains, matched case-insensitively. Defense-in-depth against multi-tenant IdP misconfiguration. Regardless of this setting, the gateway rejects an id_token whose `email_verified` claim is explicitly `false`. |
| `allowed_groups` | No | Restrict sign-in to members of these IdP groups. Requires the IdP to emit groups. Matching is exact and case-sensitive. To allow members of a nested group, list the nested group here or configure the IdP to emit flattened membership. |
| `groups_claim` | No | Which id_token claim carries group membership. Default `groups`. Microsoft Entra emits app roles under `roles`. Accepts a flat key or an RFC 6901 JSON Pointer such as `/resource_access/gateway/roles` for nested claims. |
| `groups_jsonpath` | No | [Read groups from a list of objects](#read-groups-from-a-list-of-objects) in the token, in place of `groups_claim`. Requires v2.1.331 or later on each gateway replica, because an older gateway fails to boot with the key. |
| `google_groups` | No | Look up the signed-in user's groups through the Google Workspace Admin SDK Directory API, because Google's id_token carries no groups claim. Set `service_account_json_path` to a service-account key file with domain-wide delegation on the `https://www.googleapis.com/auth/admin.directory.group.readonly` scope, and `admin_email` to a Workspace administrator the service account impersonates; the Directory API requires a real admin subject. Each user's group email addresses become their groups claim, so `allowed_groups` and `managed.policies.match.groups` match on group emails. |
| `email_claim` | No | Which id_token claim carries the user's email. Default `email`. Some IdPs, such as ADFS, emit `upn` instead. Accepts a flat key, a JSON Pointer, or a list of fallback keys where the first present key is used. |
| `scopes` | No | Full override of the OIDC scopes the gateway requests. Default `[openid, profile, email, offline_access]`. Set when your IdP rejects scopes it doesn't recognize, or requires a custom scope to emit groups or email. Must include `openid`. Dropping `offline_access` disables refresh tokens, so developers re-run the browser login every `session.ttl_hours`. See [Identity provider setup](/docs/en/claude-apps-gateway-deploy#identity-provider-setup) for per-IdP scope recipes such as Google's refresh-token flow. |
| `scope_on_refresh` | No | Also send `scope`, with the same list as the sign-in request, when the gateway exchanges a refresh token. Default `false`: the refresh request omits `scope`. Most IdPs return an id_token on every refresh and don't need this. Set `true` when your IdP returns an id_token on refresh only if asked for `openid` again, which Okta documents for its refresh grant. Without an id_token, every refresh depends on the IdP's userinfo endpoint accepting the refreshed access token. If you gate sign-in or match policies on groups and your IdP's refresh-time id_token omits them, also set `userinfo_fallback: true` so the gateway fills them from the userinfo endpoint. An IdP that granted fewer scopes than requested can reject the refresh with `invalid_scope`, including for existing sessions if you add entries to `scopes` while this is on. Unset the key if refreshes start failing at `token_endpoint` after you set it. Requires Claude Code v2.1.260 or later on the gateway server. |
| `extra_auth_params` | No | Extra query parameters appended to the IdP authorization request, verbatim. This is the override mechanism for IdP-specific behavior, such as `access_type: offline` for Google refresh tokens, `domain_hint` for some Entra tenants, or `acr_values` for step-up flows. Cannot override the gateway-managed protocol params: `state`, `nonce`, `redirect_uri`, PKCE, `scope`, `response_type`, `response_mode`, and `client_id`. |
| `userinfo_fallback` | No | When the id_token omits email or groups, fetch them from `/userinfo`. Needed for Keycloak lightweight access tokens, the Okta org server, and ADFS minimal tokens. The id_token stays authoritative; userinfo only fills gaps. Default `false`. |
| `use_pkce` | No | Send a PKCE (S256) challenge on the authorization request. Default `true`. Set `false` only if your IdP rejects PKCE for this confidential client. |
| `clock_skew_seconds` | No | Tolerate clock drift when validating id_token time claims. Default `0`, which is strict. Raise if you see "token expired / not yet valid" errors right after sign-in due to host/IdP clock skew. |
| `token_endpoint_auth_method` | No | How the gateway authenticates to the IdP's token endpoint: `client_secret_basic`, `client_secret_post`, or `private_key_jwt` for [certificate client authentication](#certificate-client-authentication). By default the gateway picks one of the two `client_secret` methods from what the IdP advertises. |
| `client_assertion` | With `private_key_jwt` | A block with `private_key_pem` and `certificate_pem`: the private key and certificate for [certificate client authentication](#certificate-client-authentication). Requires v2.1.284 or later. |
| `id_token_signed_response_alg` | No | Expected id_token signing algorithm. Default `RS256`. Set for IdPs that sign with ES256, PS256, or EdDSA. |
| `additional_authorized_parties` | No | Extra `azp` values to accept beyond `client_id`, for Keycloak broker and token-exchange flows |
| `discovery_url` | No | Fetch the discovery document from this URL instead of deriving it from `issuer`, for IdPs behind a proxy that rewrites the issuer host. The path must contain `/.well-known/`. |
| `use_proxy` | No | Send the gateway's own IdP requests through the forward proxy in `HTTPS_PROXY` or `HTTP_PROXY`, honoring `NO_PROXY`. `false` keeps those requests direct. Requires v2.1.227 or later; see [IdP requests through a forward proxy](#idp-requests-through-a-forward-proxy) below. |
| `form_action_origins` | No | Additional origins for the `/device` page's `Content-Security-Policy: form-action` directive. The gateway already allows `'self'` and the discovered `authorization_endpoint` origin, but Chrome enforces `form-action` against the entire redirect chain. If your IdP redirects through a second host, such as Azure AD federated to ADFS, hub-spoke Okta, or a corporate SSO interceptor, list every origin the authorization request may redirect through. |
| `ca_cert_pem` | No | The PEM-encoded CA certificate itself, not a path to a file. For IdP requests only, this certificate replaces all other trusted CAs. To load a mounted file, write `${file:/etc/gateway/idp-ca.pem}`. Use for Keycloak or Dex behind corporate PKI. |
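
This sketch combines several of the optional fields, assuming a Keycloak-style IdP behind corporate PKI that nests roles under `resource_access`. The issuer URL, client ID, domain, role name, and secret variable are hypothetical; your IdP may need fewer of these fields.

```yaml theme={null}
oidc:
  issuer: https://sso.corp.example.com/realms/corp   # hypothetical realm URL
  client_id: gateway                                 # hypothetical client ID
  client_secret: ${OIDC_CLIENT_SECRET}               # hypothetical variable
  allowed_email_domains:
    - example.com
  groups_claim: /resource_access/gateway/roles       # JSON Pointer to a nested claim
  allowed_groups:
    - claude-users                                   # hypothetical role; exact, case-sensitive match
  email_claim: [email, upn]                          # first key present wins
  userinfo_fallback: true                            # fill in email or groups the id_token omits
  ca_cert_pem: ${file:/etc/gateway/idp-ca.pem}       # PEM contents, loaded from a mounted file
```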

#### Read groups from a list of objects

If your IdP sends roles in a list of objects, such as one entry per application, read groups from it with `groups_jsonpath` in place of `groups_claim`.

This example reads the role names from the entry whose `resource_id` is `<id>`. Replace the field names and `<id>` with your IdP's:

```yaml theme={null}
oidc:
  groups_jsonpath: $.user_authorization[?@.resource_id=='<id>'].permissions[*].name
```

The `groups_jsonpath` field accepts these parts of RFC 9535 JSONPath:

* `.name` or `['name']`: a field
* `[*]`: each entry in a list
* `[?@.field=='value']`: the entries whose `field` is that string

To keep other applications' roles from counting as groups, filter on an ID that your IdP assigns rather than a display name.
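
To see what the filter selects, consider this sketch of decoded token claims, written as YAML for readability. The resource IDs and role names are hypothetical, and `<id>` is assumed to be `app-1234`.

```yaml theme={null}
# Hypothetical claims; the token itself carries them as JSON.
user_authorization:
  - resource_id: app-1234        # matches [?@.resource_id=='app-1234']
    permissions:
      - name: gateway-users      # selected by .permissions[*].name
      - name: gateway-admins     # selected by .permissions[*].name
  - resource_id: app-9999        # filtered out: another application
    permissions:
      - name: billing-admins     # not selected
```

Under these assumptions the developer's groups are `gateway-users` and `gateway-admins`, so an `allowed_groups` entry of `billing-admins` wouldn't let them sign in.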

#### Certificate client authentication

If your identity provider authenticates OAuth clients with a certificate instead of a client secret, as Microsoft Entra does with certificate credentials, set `token_endpoint_auth_method: private_key_jwt`. Requires Claude Code v2.1.284 or later on the gateway server.

With this configuration, the gateway sends no secret. When a developer signs in, and each time the gateway refreshes their session, it authenticates to the IdP's token endpoint with a short-lived JWT signed with the certificate's private key. The JWT is signed with RS256 and identifies the certificate by `x5t` and `x5t#S256` thumbprint headers rather than a `kid`, so your IdP must be able to find the registered certificate by thumbprint.

**1. Create the key and certificate**

Create an unencrypted RSA private key of at least 2048 bits, in PKCS#8 or PKCS#1 PEM form, and a certificate for it. The gateway refuses to start with any key that doesn't meet these conditions. This `openssl` command creates such a key with a self-signed certificate that is valid for one year:

```bash theme={null}
openssl req -x509 -newkey rsa:2048 -nodes -keyout idp-client.key -out idp-client.crt -days 365 -subj "/CN=claude-gateway"
```

It writes `idp-client.key` and `idp-client.crt` to the current directory. Copy or mount both files where the gateway can read them. The example in step 3 uses `/etc/gateway/`.

**2. Upload the certificate to the IdP**

Upload the certificate, not the private key, to the gateway's app registration at the IdP.

**3. Add the key and certificate to gateway.yaml**

Give the gateway the private key and the certificate in a `client_assertion` block. Leave `client_secret` out, because the gateway refuses to start when one is set together with `private_key_jwt`. This `oidc` block authenticates the gateway to a Microsoft Entra tenant with a certificate:

```yaml theme={null}
oidc:
  issuer: https://login.microsoftonline.com/<tenant-id>/v2.0
  client_id: <application-id>
  token_endpoint_auth_method: private_key_jwt
  client_assertion:
    private_key_pem: ${file:/etc/gateway/idp-client.key}
    certificate_pem: ${file:/etc/gateway/idp-client.crt}
```

Both values are the PEM contents, not file paths, so load mounted files with `${file:/path}` as the example does. The gateway refuses to start unless `certificate_pem` is a single PEM certificate, without the rest of its chain, whose public key matches `private_key_pem`.

**4. Restart the gateway and check the boot log**

Restart the gateway and find this line in the boot log:

```text theme={null}
[gateway] 2026-10-01T23:07:40.512Z info oidc: client authentication private_key_jwt; certificate CN=claude-gateway, SHA-1 thumbprint DE92821854EE8BAA1D98C758FAA04AABE80B9F57, expires Oct  1 23:07:31 2027 GMT
```

Compare the SHA-1 thumbprint with the one the IdP shows for the certificate you uploaded. If the certificate has expired or isn't valid yet, the gateway still starts but logs a warning that sign-ins and refreshes will fail until you replace it. To confirm that the IdP accepts the certificate, have one developer sign in through the gateway.

#### Rotate the client certificate

The gateway reads the key and certificate once at boot, so a changed file takes effect only after a restart. Rotate in this order so that no token request presents a certificate the IdP doesn't have:

1. Upload the new certificate to the IdP alongside the old one.
2. Replace the key and certificate files that `gateway.yaml` loads, then restart the gateway. If you run several replicas, a [rolling restart](/docs/en/claude-apps-gateway-deploy#upgrades) works, because the IdP has both certificates until you remove the old one.
3. After every replica has restarted, remove the old certificate from the IdP.

#### IdP requests through a forward proxy

By default, the gateway's discovery, JWKS, token, and userinfo requests go directly to the IdP. To send them through your forward proxy on v2.1.227 or later, follow these steps:

1. Set `oidc.use_proxy: true` in `gateway.yaml`.
2. Set `HTTPS_PROXY` or `HTTP_PROXY` to an `http://` proxy URL in the gateway's environment.
3. In the proxy, allow `CONNECT` to the IP address of the issuer and of every host the discovery document names. The gateway resolves each hostname itself and asks the proxy for that address.
4. Allow the gateway's [other outbound requests](#proxy-only-egress) in the proxy too, such as upstreams, telemetry, and Google group lookups.

`ca_cert_pem` and the [SSRF guard](/docs/en/claude-apps-gateway-deploy#ssrf-guard) apply on the proxied path as well.

While [proxy-only egress](#proxy-only-egress) is active, IdP requests follow the proxy unless you set `use_proxy: false`, and the gateway sends the proxy each IdP hostname without resolving it first.
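
Steps 1 and 2 can be sketched as two fragments, assuming the gateway runs as a Kubernetes container. The proxy URL is a placeholder, and the proxy's own `CONNECT` rules from steps 3 and 4 depend on your proxy product, so they aren't shown.

```yaml theme={null}
# Fragment of gateway.yaml (step 1)
oidc:
  use_proxy: true
---
# Fragment of the gateway container spec (step 2); assumes Kubernetes
env:
  - name: HTTPS_PROXY
    value: http://proxy.corp.example.com:3128   # placeholder; must be an http:// URL
```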

##### Connect to the IdP by hostname

If your proxy refuses `CONNECT` to IP addresses and you need `NO_PROXY` entries, which rule out [proxy-only egress](#proxy-only-egress), have the gateway hand the proxy your IdP's hostnames instead. Requires v2.1.331 or later.

1. Set `oidc.use_proxy: true` in `gateway.yaml`.
2. Set `CLAUDE_GATEWAY_IDP_CONNECT_BY_HOSTNAME=1` in the gateway's environment.
3. Keep the hosts in your IdP's discovery document out of `NO_PROXY` and `no_proxy`.
4. Use `https` for each IdP URL that goes through the proxy. An `http://` one fails with an `ECONNREFUSED_SSRF` error.

These setups need one more change:

* **Amazon Cognito as your IdP**: write AWS entries in `NO_PROXY` and `no_proxy` as full hostnames, because a `.amazonaws.com` suffix entry also matches Cognito's hosts.
* **`provider: anthropic` upstreams, their Workload Identity Federation token exchange, or `telemetry.forward_to`**: allow `CONNECT` to those hosts' IP addresses in the proxy. The gateway still connects to them by IP address.

> [!WARNING]
>
> With `CLAUDE_GATEWAY_IDP_CONNECT_BY_HOSTNAME` set, the gateway no longer checks the address that a proxied IdP hostname resolves to. Allow the IdP's hosts in the proxy, and have it refuse a name that resolves to a loopback, unspecified (`0.0.0.0`), link-local, or cloud metadata address.
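
A sketch of the environment for this setup, assuming a Kubernetes container, Amazon Cognito as the IdP, and a Bedrock upstream in `us-east-1` that should bypass the proxy. The proxy URL is a placeholder, and `oidc.use_proxy: true` is assumed to be set in `gateway.yaml`.

```yaml theme={null}
# Fragment of the gateway container spec; assumes Kubernetes
env:
  - name: HTTPS_PROXY
    value: http://proxy.corp.example.com:3128      # placeholder
  - name: CLAUDE_GATEWAY_IDP_CONNECT_BY_HOSTNAME
    value: "1"                                     # quoted: env values are strings
  # Full hostnames rather than .amazonaws.com, so Cognito stays on the proxy
  - name: NO_PROXY
    value: bedrock-runtime.us-east-1.amazonaws.com
  - name: no_proxy
    value: bedrock-runtime.us-east-1.amazonaws.com
```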

#### Proxy-only egress

With proxy-only egress, the gateway sends hostnames to your forward proxy without resolving them. Turn it on when the proxy refuses `CONNECT` to an IP address, or when the pod reaches other hosts only through the proxy and can't resolve public DNS names itself. Requires v2.1.277 or later.

> [!WARNING]
>
> Turn this on only when the proxy's allowlist is at least as strict as the gateway's own check. A proxy that connects anywhere it's asked removes the gateway's [SSRF guard](/docs/en/claude-apps-gateway-deploy#ssrf-guard) for the requests it carries.
>
> While proxy-only egress is active, the gateway doesn't check the address a proxied hostname resolves to. The proxy must refuse these destinations both by name and by resolved address:
>
> * Cloud metadata endpoints such as `169.254.169.254` and `metadata.google.internal`
> * Link-local addresses
> * The proxy host's own loopback and the unspecified address, `0.0.0.0`

Proxy-only egress stays off unless the gateway's environment meets all three of these conditions:

* `HTTPS_PROXY` or `HTTP_PROXY` is set.
* `NO_PROXY` and `no_proxy` are empty. If your platform injects either into pods, set both to an empty value on the gateway container.
* `CLAUDE_GATEWAY_ALLOW_LOOPBACK` isn't turned on. If a collector or IdP listens on the pod's own loopback, give it an address the proxy can reach, because the gateway refuses `localhost`-style names while proxy-only egress is active.

You turn it on with an environment variable rather than a config key, so nothing in `gateway.yaml` can relax the gateway's address check.

Set `CLAUDE_GATEWAY_PROXY_IS_EGRESS_BOUNDARY=1` in the gateway's environment, next to the proxy variables:

```bash theme={null}
export HTTPS_PROXY=http://proxy.corp.example.com:3128
export NO_PROXY=
export no_proxy=
export CLAUDE_GATEWAY_PROXY_IS_EGRESS_BOUNDARY=1
```
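
On a platform that injects `NO_PROXY` or `no_proxy` into pods, the same settings might look like this sketch, assuming a Kubernetes container spec. Whether an explicit empty value overrides the injected one depends on how your platform injects it, so check the boot log afterward.

```yaml theme={null}
# Fragment of the gateway container spec; assumes Kubernetes
env:
  - name: HTTPS_PROXY
    value: http://proxy.corp.example.com:3128
  - name: NO_PROXY
    value: ""          # explicitly empty
  - name: no_proxy
    value: ""          # explicitly empty
  - name: CLAUDE_GATEWAY_PROXY_IS_EGRESS_BOUNDARY
    value: "1"         # quoted: env values are strings
```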

In the proxy, allow every destination the gateway needs, including an internal collector and any host configured by IP address.

To confirm it's active, find the `network: proxy <host> is the egress boundary` line in the boot log at the default log level. If one of the three conditions isn't met, the log shows a warning naming the variable, and the gateway keeps the default behavior.

The following table shows how outbound requests leave a gateway that has `HTTPS_PROXY` set:

| Outbound request | Default | Proxy-only egress active |
| - | - | - |
| `provider: anthropic` upstreams, Workload Identity Federation token exchange, `telemetry.forward_to` exports | Resolved and checked locally, then `CONNECT` to the checked IP address through the proxy. A telemetry collector listed in `NO_PROXY` is reached directly instead | Hostname handed to the proxy |
| IdP discovery, JWKS, token, and userinfo | Direct unless [`oidc.use_proxy: true`](#idp-requests-through-a-forward-proxy), then `CONNECT` to the checked IP address, or to the hostname if you [connect by hostname](#connect-to-the-idp-by-hostname) | Hostname handed to the proxy, unless `oidc.use_proxy: false` keeps an internal IdP direct |
| Amazon Bedrock, Claude Platform on AWS, Claude Models on Google Cloud (Anthropic managed), Google Cloud's Agent Platform, and Microsoft Foundry upstreams; Google group lookups | Hostname handed to the proxy | Unchanged |

### `session`

The `session` block shapes the bearer tokens the gateway mints after sign-in: the secret that signs them and how long they live.

| Field | Required | Description |
| - | - | - |
| `jwt_secret` | Yes | At least 32 bytes of entropy, for example from `openssl rand -base64 32`. Signs the gateway's HS256 bearer tokens. Accepts a single string or an array for rotation: index 0 signs and all entries verify. To rotate the secret, see [JWT secret rotation](/docs/en/claude-apps-gateway-deploy#jwt-secret-rotation). |
| `ttl_hours` | No | Gateway bearer token lifetime. Default `1`. The CLI silently refreshes before expiry when the IdP issues refresh tokens. A shorter lifetime deprovisions faster; a longer one makes fewer IdP round-trips. If your IdP can't issue refresh tokens because `offline_access` is unavailable, there is no silent refresh, so raise this to `8` or `12` to avoid sending developers back to the browser login every hour. |
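
This sketch shows the array form of `jwt_secret` partway through a rotation, assuming two hypothetical environment variables and an IdP that can't issue refresh tokens.

```yaml theme={null}
session:
  jwt_secret:
    - ${GATEWAY_JWT_SECRET_NEW}   # hypothetical; index 0 signs new tokens and verifies
    - ${GATEWAY_JWT_SECRET_OLD}   # hypothetical; only verifies tokens it signed earlier
  ttl_hours: 8                    # longer lifetime, because there is no silent refresh
```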

### `store`

The `store` block points the gateway at its PostgreSQL database, which holds device grants and rate-limit counters.

| Field | Required | Description |
| - | - | - |
| `postgres_url` | Yes | `postgres://` or `postgresql://` URL with one host, not a comma-separated list. The gateway runs its own schema migrations at boot and on upgrade, so the role needs rights to create and alter tables on the target schema. See [Upgrades](/docs/en/claude-apps-gateway-deploy#upgrades) and [Postgres](/docs/en/claude-apps-gateway-deploy#postgres). |
| `username` | No | Overrides the user in `postgres_url` |
| `password` | No | Database credential. Set it here rather than in `postgres_url` so the credential stays out of the URL. Accepts any characters and takes precedence over URL credentials. |
| `max_connections` | No | Postgres connection-pool size per replica. Default `5`. With [spend limits](#admin) enabled, the gateway makes a few database operations per inference request, so raise it for a dedicated database under load, within what [Size the connection pool](/docs/en/claude-apps-gateway-deploy#size-the-connection-pool) allows. |
| `connect_timeout_seconds` | No | Seconds the gateway waits when it opens a Postgres connection. A whole number from `1` to `60`, default `5`. Raise it if connection attempts time out when a new gateway instance starts. Requires Claude Code v2.1.274 or later on the gateway server. |
| `readiness_grace_seconds` | No | How many seconds `/readyz` keeps reporting ready after Postgres stops answering. A whole number from `0` to `3600`, default `0`. See [Outage behavior](/docs/en/claude-apps-gateway-deploy#outage-behavior) for how to pick a value. Requires Claude Code v2.1.282 or later on the gateway server. |

For local development, point `postgres_url` at a throwaway Postgres container, for example `docker run --rm -p 127.0.0.1:5432:5432 -e POSTGRES_HOST_AUTH_METHOD=trust postgres`.
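
A sketch of a tuned `store` block, assuming a dedicated database and spend limits enabled. The hostname, role, secret path, and numeric values are illustrative assumptions, not recommendations. The commented URL assumes the throwaway container's default `postgres` user and database.

```yaml theme={null}
store:
  postgres_url: postgres://db.internal.example.com:5432/gateway   # hypothetical; one host only
  username: gateway                                               # hypothetical role
  password: ${file:/var/run/secrets/gateway/pg-password}          # hypothetical mount path
  max_connections: 10            # illustrative; per replica, default 5
  connect_timeout_seconds: 10    # illustrative; 1 to 60, default 5
  readiness_grace_seconds: 30    # illustrative; 0 to 3600, default 0
  # Local development with the throwaway container (trust auth, no password):
  # postgres_url: postgres://postgres@127.0.0.1:5432/postgres
```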

### `upstreams`

`upstreams` is an ordered list. The gateway forwards inference to the first upstream that resolves the requested model, passing over any upstream whose [`groups` list](#send-each-team-to-its-own-upstream) excludes the developer.

On a `5xx`, `429`, `401`, `403`, `404`, or timeout, the gateway fails over to the next upstream. It doesn't fail over on other `4xx` statuses, because those errors are attributable to the request. Failover on `404` requires gateway v2.1.198 or later.

As exceptions, the gateway doesn't fail over on these `429` and `403` responses:

* **`429`**: when an upstream with `forward_user_identity: true` returns it to a request that carried the developer's email. See [how a per-user limit denial reaches the developer](#per-user-identity-headers-for-a-proxy-you-run).
* **`403`**: when Amazon Bedrock returns it to a request that carried a [user profile ID](https://platform.claude.com/docs/en/manage-claude/user-profiles/platforms#amazon-bedrock), for a reason other than the gateway's AWS credentials or Bedrock IAM permissions. Check whether Anthropic has [restricted or banned that user profile](https://platform.claude.com/docs/en/manage-claude/user-profiles/manage-profiles#check-whether-anthropic-has-restricted-or-banned-a-profile). This exception requires gateway v2.1.348 or later.
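
A minimal sketch of list order as failover order, assuming both upstreams resolve the requested model and neither has a `groups` list:

```yaml theme={null}
upstreams:
  - provider: bedrock              # tried first
    region: us-east-1
    auth: {}                       # AWS default credential chain
  - provider: anthropic            # tried only when the first upstream fails over
    auth:
      api_key: ${ANTHROPIC_API_KEY}
```

With this list, a `503` or a timeout from Bedrock sends the request on to the Anthropic API, while a `400` from Bedrock goes back to the developer without a second attempt.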

> [!NOTE]
>
> After you rotate a key, token, or key file that you gave an upstream in its `auth` block, [restart the gateway](/docs/en/claude-apps-gateway-deploy#upgrades), because it reads them at startup. A new token in [`identity_token_file`](#anthropic-api) takes effect without a restart.

#### Upstream error messages

When an upstream returns a status the gateway doesn't [fail over](#upstreams) on, the developer receives that upstream's response.

When every upstream the gateway tries fails with a status or timeout that triggers failover, the developer receives the first of these responses that applies:

1. The last `429`
2. The last `401` or `403`
3. The last `404`
4. The last `501`
5. The gateway's own `502`, `all upstreams failed (N attempted)`. N counts your [`upstreams`](#upstreams) entries, including skipped ones, minus any whose [`groups`](#send-each-team-to-its-own-upstream) list excludes the developer.
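
The precedence above can be traced through this sketch. It assumes that both upstreams resolve the model and that `groups` names the IdP groups allowed to use an upstream; the `research` group is hypothetical.

```yaml theme={null}
upstreams:
  - provider: bedrock
    region: us-east-1
    auth: {}
  - provider: anthropic
    groups: [research]             # hypothetical group; assumed to list who may use this upstream
    auth:
      api_key: ${ANTHROPIC_API_KEY}

# Developer in research:
#   bedrock 429, anthropic 503  ->  429 (rule 1)
#   bedrock 404, anthropic 401  ->  401 (rule 2 outranks rule 3)
#   bedrock 503, anthropic 503  ->  502, all upstreams failed (2 attempted)
# Developer outside research:
#   bedrock 503                 ->  502, all upstreams failed (1 attempted)
```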

When the gateway returns an upstream's response, it keeps the upstream's status code. An Anthropic API upstream's error body reaches the developer unchanged.

Upstreams other than `provider: anthropic` can name your account IDs, role ARNs, and project IDs in their error text. The gateway records that full text in the [operational log](/docs/en/claude-apps-gateway-deploy#logs). The developer sees messages such as these from those upstreams:

* `400` or `413` in Anthropic's standard error envelope: the upstream's own message, such as `prompt is too long`. Claude Platform on AWS, Agent Platform, and Microsoft Foundry return this envelope for model API rejections.
* `400` or `413` in the provider's own shape: a `capability_rejected:` token. When the gateway can't classify the rejection, the message is `upstream rejected the request` on a `400` or `request too large for this upstream` on a `413`.
* Any other status: a generic per-status message, such as `upstream rate limit exceeded` on a `429`.

For example, the gateway replaces Amazon Bedrock's `Input is too long for requested model.` with `capability_rejected: prompt_too_long`. Claude Code [compacts automatically](/docs/en/errors#prompt-is-too-long) on that token, as it does on `prompt is too long`.

Keeping a cloud upstream's `400` or `413` message, or replacing it with a `capability_rejected:` token, requires gateway v2.1.233 or later.

#### Anthropic API

The minimal Anthropic upstream is an API key from the [Claude Console](https://platform.claude.com):

```yaml theme={null}
upstreams:
  - provider: anthropic
    auth:
      api_key: ${ANTHROPIC_API_KEY}
    # OR an OAuth bearer (e.g. a Workload-Identity-Federation-exchanged token):
    #   oauth_token: ${file:/var/run/secrets/anthropic-oauth-token}
    # base_url: https://api.anthropic.com   # default
```

The two credential forms differ in the header they send:

* **`api_key`**: sends `x-api-key`
* **`oauth_token`**: sends `Authorization: Bearer`. Use the bearer form when your org issues short-lived tokens instead of long-lived API keys. The bearer is read once at startup, so refresh by remounting the secret and restarting.

To use Workload Identity Federation instead of a static key or bearer, [create a federation rule](https://platform.claude.com/docs/en/manage-claude/workload-identity-federation). Then mount your workload's OIDC JWT as a file, such as a Kubernetes projected service-account token or a CI platform's id-token. The gateway exchanges the JWT for a short-lived bearer and refreshes it automatically.

```yaml theme={null}
upstreams:
  - provider: anthropic
    auth:
      federation_rule_id: ${ANTHROPIC_FEDERATION_RULE_ID}
      organization_id: ${ANTHROPIC_ORGANIZATION_ID}
      identity_token_file: /var/run/secrets/anthropic/id-token
      # workspace_id: wrkspc_...       # required if the rule covers >1 workspace
      # service_account_id: svac_...   # optional expected-target check
```

##### Per-user identity headers for a proxy you run

You can point a `provider: anthropic` upstream's `base_url` at a proxy you run instead of at the Anthropic API. To tell that proxy which developer sent each request, set `forward_user_identity: true` on that upstream. The proxy can then attribute spend per developer. Requires a gateway running Claude Code v2.1.233 or later.

For example, for a proxy at `upstream-gateway.internal.example.com`:

```yaml theme={null}
upstreams:
  - provider: anthropic
    base_url: https://upstream-gateway.internal.example.com
    auth:
      api_key: ${PROXY_KEY}
    forward_user_identity: true        # default false
```

The gateway adds these headers to every request it forwards to that upstream:

| Header | Value |
| - | - |
| `x-litellm-end-user-id` | The developer's email, when the IdP supplied one. |
| `x-claude-gateway-user-id` | The developer's IdP subject, from the token's `sub` claim. |
| `x-claude-gateway-user-email` | The developer's email, when the IdP supplied one. |

When the IdP token carries no email, the gateway sends only `x-claude-gateway-user-id` and omits the two email headers. If your IdP puts the email in a different claim, set [`oidc.email_claim`](#oidc) to that claim.

Your proxy doesn't receive the [`x-claude-code-*` headers](/docs/en/llm-gateway-protocol#request-headers) that Claude Code sends, such as `x-claude-code-session-id`. The gateway doesn't pass them to any upstream, so group requests by developer with the headers in the table above.

When your proxy answers `429` to a request that carried the developer's email, the gateway returns that response to the developer as-is instead of failing over to the next upstream, so your proxy's per-user budget or rate limit holds. The proxy's other responses follow the ordinary [failover rules](#upstreams). If a developer's IdP token carries no email, the gateway forwards their requests without the email headers, so a `429` to one of those requests counts as upstream capacity and fails over. Before v2.1.267 on the gateway server, every `429` failed over.

Set `forward_user_identity` only on an upstream whose `base_url` is a proxy you operate. The gateway sends developer emails to whatever server that `base_url` names. If the `base_url` is the Anthropic API, which is the default, the gateway refuses to start.
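This sketch shows how those rules combine when a proxy has a fallback behind it. The upstream names and the `ANTHROPIC_API_KEY` variable are placeholders.

```yaml theme={null}
upstreams:
  - name: budget-proxy                 # hypothetical name
    provider: anthropic
    base_url: https://upstream-gateway.internal.example.com
    auth:
      api_key: ${PROXY_KEY}
    forward_user_identity: true        # a 429 on a request with an email goes to the developer
  - name: anthropic-direct             # hypothetical name
    provider: anthropic
    auth:
      api_key: ${ANTHROPIC_API_KEY}    # placeholder variable
    # No forward_user_identity here: this upstream uses the Anthropic API base_url.
```

With this order, `anthropic-direct` serves requests that fail over from the proxy, including a `429` on a request that carried no email.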

> [!NOTE]
>
> If you set `forward_user_identity` on an Amazon Bedrock upstream, the gateway exits at startup with `Unrecognized key(s) in object: 'forward_user_identity'`. If your proxy sits in front of Bedrock, list it as a `provider: anthropic` upstream instead. The gateway sends that upstream the Anthropic Messages format, so your proxy has to [translate requests for Bedrock](/docs/en/llm-gateway-protocol#format-mismatch-with-the-upstream). To name each developer to AWS instead, see [Per-developer AWS cost attribution](#per-developer-aws-cost-attribution).

#### Amazon Bedrock

To send inference through [Amazon Bedrock](/docs/en/amazon-bedrock), add a `bedrock` upstream with a region and AWS credentials:

```yaml theme={null}
upstreams:
  - provider: bedrock
    region: us-east-1
    auth: {}                           # preferred: AWS default credential chain
    # OR explicit credentials:
    # auth:
    #   aws_access_key_id: ${AWS_AKID}
    #   aws_secret_access_key: ${AWS_SK}
    #   aws_session_token: ${AWS_ST}
    # OR a Bedrock API bearer token:
    # auth:
    #   aws_bearer_token: ${AWS_BEARER_TOKEN}
    # Override the bedrock-runtime endpoint for FIPS or VPC-endpoint deployments:
    # base_url: https://bedrock-runtime-fips.us-east-1.amazonaws.com
```

An empty `auth` block uses the AWS SDK's default credential chain: environment variables, `~/.aws/credentials`, an ECS task role, EC2 instance metadata, or IAM Roles for Service Accounts (IRSA) on EKS. In production, give the gateway pod an IAM role instead of embedding static keys in a container image.
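On EKS, giving the pod a role comes down to annotating its service account. A minimal sketch, assuming a placeholder account ID, namespace, and service account name, and a role whose trust policy already covers your cluster's OIDC provider:

```yaml theme={null}
apiVersion: v1
kind: ServiceAccount
metadata:
  name: claude-gateway                 # hypothetical; set it as the pod's serviceAccountName
  namespace: claude                    # hypothetical namespace
  annotations:
    # 111111111111 is a placeholder account ID
    eks.amazonaws.com/role-arn: arn:aws:iam::111111111111:role/claude-gateway
```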

The AWS setup for an Amazon Bedrock upstream covers permissions, model access, credentials, and regions:

| Setup | How |
| - | - |
| IAM permissions | Grant the gateway's principal `bedrock:InvokeModel` and `bedrock:InvokeModelWithResponseStream` on both the inference-profile ARNs and the underlying foundation-model ARNs. For the built-in catalog in US regions: `arn:aws:bedrock:<region>:<account>:inference-profile/us.anthropic.*` and `arn:aws:bedrock:*::foundation-model/anthropic.*`. Also grant `bedrock:CountTokens` on the foundation-model ARNs so the gateway can count input tokens. If you omit it, the gateway or Claude Code can send a billed model request to get a count. |
| Model access | Amazon Bedrock enables model access by default in commercial regions. The remaining account-level gate is Anthropic's one-time use case form: if no one in your AWS account has submitted it, open the Amazon Bedrock console, select an Anthropic model from the Model catalog, and complete the form. See [Submit use case details](/docs/en/amazon-bedrock#1-submit-use-case-details) for the AWS Organizations form and the permissions the submitter needs. |
| EKS (IRSA) | Create an IAM role with the policy above and a trust policy for your cluster's OIDC provider scoped to the gateway's service account. Annotate the service account with `eks.amazonaws.com/role-arn: arn:aws:iam::<acct>:role/claude-gateway`. `auth: {}` picks it up. |
| ECS / EC2 | Attach the IAM role to the task definition or instance profile. `auth: {}` picks it up. |
| Anywhere else | Pass credentials through the `AWS_ACCESS_KEY_ID`, `AWS_SECRET_ACCESS_KEY`, and `AWS_SESSION_TOKEN` environment variables, or set them explicitly in `auth:` with `${VAR}` expansion. |
| Region | `region:` is the API endpoint region. Cross-region inference profiles route requests across the regions in their geography (US, EU, or APAC). For non-US or [AWS GovCloud (US)](#aws-govcloud-us) regions, or for provisioned-throughput ARNs, add a [`models:`](#models) block with the right per-upstream IDs. |
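The IAM permissions row can be sketched as a CloudFormation template. It assumes the built-in catalog, a stack deployed in the same US region as the upstream's `region`, and an existing role named `claude-gateway`; the resource name is a placeholder.

```yaml theme={null}
AWSTemplateFormatVersion: "2010-09-09"
Resources:
  GatewayBedrockPolicy:                # hypothetical resource name
    Type: AWS::IAM::ManagedPolicy
    Properties:
      Roles:
        - claude-gateway               # assumption: the gateway's existing role
      PolicyDocument:
        Version: "2012-10-17"
        Statement:
          # Inference needs both the profile and the models behind it.
          - Effect: Allow
            Action:
              - bedrock:InvokeModel
              - bedrock:InvokeModelWithResponseStream
            Resource:
              - !Sub "arn:aws:bedrock:${AWS::Region}:${AWS::AccountId}:inference-profile/us.anthropic.*"
              - "arn:aws:bedrock:*::foundation-model/anthropic.*"
          # Token counting targets the foundation models only.
          - Effect: Allow
            Action: bedrock:CountTokens
            Resource: "arn:aws:bedrock:*::foundation-model/anthropic.*"
```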

##### Apply an Amazon Bedrock guardrail

To apply an Amazon Bedrock guardrail to every inference request the gateway sends through a Bedrock upstream, add a `guardrail` block to that upstream. Requires Claude Code v2.1.281 or later on the gateway server.

```yaml theme={null}
upstreams:
  - provider: bedrock
    region: us-east-1
    auth: {}
    guardrail:
      id: gr-abc123                    # guardrail ID or full ARN
      version: "1"                     # a published version number, or DRAFT
                                       # keep the quotes: a bare 1 fails at boot
```

Also grant `bedrock:ApplyGuardrail` on the guardrail to the principal that signs this upstream's requests: the gateway's AWS principal, or with [`assume_role`](#bedrock-in-another-aws-account) the role named in `role_arn`.
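A sketch of that grant as a CloudFormation template, assuming the guardrail is in the stack's own account and region and that the signing principal is a role named `claude-gateway` (a placeholder):

```yaml theme={null}
AWSTemplateFormatVersion: "2010-09-09"
Resources:
  GatewayGuardrailPolicy:              # hypothetical resource name
    Type: AWS::IAM::ManagedPolicy
    Properties:
      Roles:
        - claude-gateway               # assumption: use the role_arn role with assume_role
      PolicyDocument:
        Version: "2012-10-17"
        Statement:
          - Effect: Allow
            Action: bedrock:ApplyGuardrail
            # gr-abc123 is the example guardrail ID; use your own
            Resource: !Sub "arn:aws:bedrock:${AWS::Region}:${AWS::AccountId}:guardrail/gr-abc123"
```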

A guardrail affects other upstreams and requests in these ways:

* **Other `bedrock` upstreams**: set `guardrail` on every one or on none. The gateway refuses to start on a mix, because [failover](#multiple-upstreams) could otherwise send a request to a Bedrock upstream that has no guardrail.
* **Other providers**: the guardrail covers Bedrock upstreams only. The gateway sends requests to any other provider in `upstreams` without the guardrail. The exception is [`mantle`](#amazon-bedrock-mantle-endpoint): if you list a `mantle` upstream, the gateway refuses to start.
* **Requests with an `amazon-bedrock-*` body field**: the gateway answers 400 when a `/v1/messages` request with a field such as `amazon-bedrock-guardrailConfig` reaches a Bedrock upstream that has `guardrail` set.
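The all-or-none rule looks like this with two regions. The sketch assumes you created a guardrail in each region; the upstream names and `gr-def456` are placeholders.

```yaml theme={null}
upstreams:
  - name: bedrock-east                 # hypothetical name
    provider: bedrock
    region: us-east-1
    auth: {}
    guardrail:
      id: gr-abc123
      version: "1"
  - name: bedrock-west                 # hypothetical name
    provider: bedrock
    region: us-west-2
    auth: {}
    guardrail:                         # omit this block and the gateway refuses to start
      id: gr-def456                    # assumption: a matching guardrail in us-west-2
      version: "1"
```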

> [!WARNING]
>
> By default the gateway adds no input tags to prompts, so a guardrail filter that Amazon Bedrock applies only to tagged input doesn't run on traffic through the gateway. To add the tags, set [`input_tagging`](#add-guardrail-input-tags). For which filters depend on input tags, see [input tags](https://docs.aws.amazon.com/bedrock/latest/userguide/guardrails-tagging.html) in the Amazon Bedrock documentation.

##### Add guardrail input tags

To have the gateway add the input tags that an Amazon Bedrock guardrail's [prompt attacks filter](https://docs.aws.amazon.com/bedrock/latest/userguide/guardrails-prompt-attack.html) needs, set `input_tagging` in the `guardrail` block and restart the gateway. Set the same value on every `bedrock` upstream, or the gateway refuses to start. Requires Claude Code v2.1.316 or later on the gateway server. A gateway on a version that lacks the key exits at startup with `Unrecognized key(s) in object: 'input_tagging'`.

> [!WARNING]
>
> According to [Amazon Bedrock's documentation](https://docs.aws.amazon.com/bedrock/latest/userguide/guardrails-tagging.html), every filter in the guardrail stops evaluating untagged content once a request carries input tags. Try `input_tagging` on a test gateway before you set it on one that developers use.

`input_tagging` takes one of these values:

| `input_tagging` | Where the gateway tags text | After the guardrail blocks a prompt |
| :- | :- | :- |
| `last_message` | The `user` messages since Claude's last reply | In Claude Code, the next prompt can pass, and Claude then receives the blocked prompt as part of the conversation |
| `user_messages` | `user` messages | Later prompts in the session can be blocked as well, until the developer removes the blocked prompt |
| `all_messages` | `user` and `assistant` messages | Same as `user_messages` |
| `all_messages_and_system` | The system prompt and every message, including [mid-conversation system messages](/docs/en/llm-gateway-protocol#feature-pass-through) | Same as `user_messages` |

With `last_message`, if the `user` messages since Claude's last reply hold no text to tag, the gateway tags the mid-conversation system messages since that reply instead. A tool call counts as a reply.

Amazon Bedrock's guidance for the prompt attacks filter is to [tag user input so that the system prompt is excluded](https://docs.aws.amazon.com/bedrock/latest/userguide/guardrails-prompt-attack.html). If you set `all_messages_and_system`, a filter that flags Claude Code's own system prompt can block requests.

The example below tags text in every `user` message:

```yaml theme={null}
upstreams:
  - provider: bedrock
    region: us-east-1
    auth: {}
    guardrail:
      id: gr-abc123
      version: "1"
      input_tagging: user_messages
```

`user` messages can also hold text that Claude Code adds, such as [system reminders](/docs/en/glossary#system-reminder), so check on the test gateway that ordinary requests aren't blocked.

In Anthropic's testing, a tagged session kept its [prompt cache](/docs/en/prompt-caching) reads from one prompt to the next, and the tags added no input tokens.

##### What input tags don't cover

No `input_tagging` value stops a developer who deliberately puts text where no tag goes. Don't count on the guardrail to evaluate these parts of a request:

* **Content the gateway doesn't tag**: messages that your `input_tagging` value leaves out, tool definitions, tool call inputs, images, and PDFs, among others. Unless you set `all_messages_and_system`, the system prompt is untagged too.
* **Tool results**: these hold what Claude's tools return, such as file contents and web pages. In Anthropic's testing, a word filter didn't evaluate them, with or without tags.

If your AWS account or organization enforces a guardrail, see [Amazon Bedrock's documentation](https://docs.aws.amazon.com/bedrock/latest/userguide/guardrails-enforcements.html) for how that guardrail treats input tags.

##### Log which guardrail filter fired

To find out which Amazon Bedrock guardrail filter blocked a developer's request, set `guardrail_trace: true` on the Bedrock upstream, restart the gateway, and have the developer send the request again. Then find the request's `guardrail.trace` event in the [audit log](/docs/en/claude-apps-gateway-deploy#logs). Requires Claude Code v2.1.314 or later on the gateway server.

```yaml theme={null}
upstreams:
  - provider: bedrock
    region: us-east-1
    auth: {}
    guardrail:
      id: gr-abc123
      version: "1"
    guardrail_trace: true              # default false; beside guardrail, not inside it
```

The gateway writes a `guardrail.trace` event, without the matched text, when a filter fired or the guardrail's action is `INTERVENED`. Find the developer's events by `email` or `sub`. One streamed request can produce several events, and one of them can have an empty `filters` list, so read every event that has the same `request_id`.

A `guardrail.trace` event has these fields:

| Field | What it holds |
| - | - |
| `request_id` | The request's ID |
| `sub`, `email` | The developer's user ID and email |
| `upstream` | The upstream the reply came from |
| `action` | The guardrail's action, such as `INTERVENED` |
| `filters` | The filters that fired. The list is empty when AWS sends no filter detail |
| `filters[].side` | `input` or `output` |
| `filters[].guardrail` | The guardrail's ID |
| `filters[].policy` | The Bedrock policy and list, such as `contentPolicy.filters` or `sensitiveInformationPolicy.piiEntities` |
| Other `filters[]` fields | An entry can also carry fields such as `action`, `name`, `type`, `confidence`, `filterStrength`, `score`, and `threshold` |

The event leaves out the text a filter matched, including the `match` field of Bedrock's trace. Developers don't receive Bedrock's trace data, because the gateway removes it from each reply, streamed or not.

If a client sends an `amazon-bedrock-*` field in a `/v1/messages` request body, the gateway answers 400 on an upstream that sets `guardrail_trace`.

##### AWS GovCloud (US)

To use Amazon Bedrock in AWS GovCloud (US), change the upstream's region, your model IDs, and your IAM permissions. In GovCloud, use `us-gov.` inference profiles in place of the `us.` profiles in the gateway's built-in catalog.

1. Set the upstream's `region` field to `us-gov-west-1` or `us-gov-east-1`.
2. Run `aws bedrock list-inference-profiles --region <region>` to see the profiles your account has.
3. List each model you serve in the [`models`](#models) block with its `us-gov.` profile in the `upstream_model` field, keyed by the upstream's name, such as `bedrock: us-gov.anthropic.claude-sonnet-5` for an upstream with no `name` field.
4. Set `auto_include_builtin_models: false` to expose only the models you list.
5. In the [IAM permissions](#amazon-bedrock), replace `arn:aws:` with `arn:aws-us-gov:` and `us.anthropic.*` with `us-gov.anthropic.*`.
6. Check that your `models` block includes Claude Code's default model and its [Haiku model for background tasks](/docs/en/llm-gateway-protocol#requests-and-defaults-by-connection-method). If it omits either one, add a policy as described after these steps.

Adding your first [policy](#managed) can [turn off settings from other managed sources](#precedence-with-other-managed-sources). To add the policy from step 6, follow these steps:

1. Set the policy's `availableModels` key to the `id` of each entry in your `models` block.
2. [Have sessions start on a model the policy allows](#start-sessions-on-a-model-the-policy-allows).

To use the FIPS endpoint, set the upstream's `base_url` field to `https://bedrock-runtime-fips.<region>.amazonaws.com`. Setting `AWS_USE_FIPS_ENDPOINT=true` doesn't redirect model requests to that endpoint.
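The `gateway.yaml` side of these steps can be sketched as follows. The sketch assumes `auto_include_builtin_models` is a top-level key, that `claude-sonnet-5` is the `id` clients send, and that your account has the profile shown. It leaves out the policy from step 6.

```yaml theme={null}
upstreams:
  - provider: bedrock
    region: us-gov-west-1
    auth: {}
    # Optional: the FIPS endpoint for model requests
    base_url: https://bedrock-runtime-fips.us-gov-west-1.amazonaws.com

auto_include_builtin_models: false     # assumption: top-level key

models:
  - id: claude-sonnet-5                # assumption: the name clients request
    upstream_model:
      bedrock: us-gov.anthropic.claude-sonnet-5   # confirm with list-inference-profiles
```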

> [!WARNING]
>
> If the gateway also has upstreams outside GovCloud, a developer's whole conversation can go to one of them without notice. To prevent that, give every upstream a [`groups` list](#send-each-team-to-its-own-upstream), and keep each developer's groups on upstreams that are all inside or all outside GovCloud. Requires v2.1.314 or later on the gateway server.
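A sketch of that split, assuming `groups` is a list of IdP group names on each upstream. The upstream names, group names, and credential variables are placeholders, and no developer should belong to both groups.

```yaml theme={null}
upstreams:
  - name: bedrock-gov                  # hypothetical name
    provider: bedrock
    region: us-gov-west-1
    auth: {}
    groups: [gov-engineering]          # hypothetical IdP group
  - name: bedrock-commercial           # hypothetical name
    provider: bedrock
    region: us-east-1
    auth:                              # separate credentials: a different AWS partition
      aws_access_key_id: ${COMMERCIAL_AKID}      # placeholder variable
      aws_secret_access_key: ${COMMERCIAL_SK}    # placeholder variable
    groups: [commercial-engineering]   # hypothetical IdP group
```

Because these upstreams set `name`, key each `upstream_model` entry by `bedrock-gov` or `bedrock-commercial` rather than `bedrock`.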

##### Bedrock in another AWS account

Set `assume_role` on a Bedrock upstream and the gateway uses its own AWS identity only to call `sts:AssumeRole` on a role you name, which can be in a different AWS account from the gateway. Every Bedrock request from that upstream is signed with the one-hour credentials STS returns, so no long-lived access key crosses accounts.

Requires a gateway running Claude Code v2.1.281 or later. An earlier gateway refuses to start when it finds the key.

```yaml theme={null}
upstreams:
  - name: bedrock-isolated
    provider: bedrock
    region: us-east-1
    auth: {}                           # the gateway's own role: it only calls STS
    assume_role:
      role_arn: arn:aws:iam::222222222222:role/claude-gateway-bedrock
      # external_id: ${BEDROCK_ROLE_EXTERNAL_ID}   # when the role's trust policy requires one
```

The `assume_role` block takes three keys:

| Key | Meaning |
| - | - |
| `role_arn` | The IAM role the gateway assumes, as an `arn:aws:iam::` or `arn:aws-us-gov:iam::` ARN. Give it the [Bedrock permissions](#amazon-bedrock) this upstream needs, `bedrock:CountTokens` included, plus `bedrock:ApplyGuardrail` when the upstream sets `guardrail`. |
| `external_id` | Optional. Sent as the external ID on every `sts:AssumeRole` call. Set it when the role's trust policy requires one, and quote it if it's all digits. |
| `session_name` | Optional. `email` or `sub` gives each developer their own session: see [Per-developer AWS cost attribution](#per-developer-aws-cost-attribution). Unset, every request uses one session named `claude-apps-gateway`. |

The role's trust policy names the gateway's own principal, such as its IRSA or ECS task role. That principal needs `sts:AssumeRole` on the role and no Bedrock permission of its own. In the example trust policy below, drop the `Condition` element if you don't set `external_id`.

```json theme={null}
{
  "Version": "2012-10-17",
  "Statement": [{
    "Effect": "Allow",
    "Principal": { "AWS": "arn:aws:iam::111111111111:role/claude-gateway" },
    "Action": "sts:AssumeRole",
    "Condition": { "StringEquals": { "sts:ExternalId": "your-external-id" } }
  }]
}
```
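The trust policy is one half of a cross-account grant. The other half, the permission on the gateway's own principal, can be sketched as a CloudFormation template deployed in the gateway's account. It reuses the example account IDs and role names; the resource name is a placeholder.

```yaml theme={null}
AWSTemplateFormatVersion: "2010-09-09"
Resources:
  GatewayAssumeRolePolicy:             # hypothetical resource name
    Type: AWS::IAM::ManagedPolicy
    Properties:
      Roles:
        - claude-gateway               # the principal the trust policy names
      PolicyDocument:
        Version: "2012-10-17"
        Statement:
          - Effect: Allow
            Action: sts:AssumeRole
            # The role_arn from the upstream's assume_role block
            Resource: "arn:aws:iam::222222222222:role/claude-gateway-bedrock"
```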

An upstream with `assume_role` behaves as follows:

* If STS refuses the call or is unreachable, the gateway doesn't send the request with the upstream's own credentials. It logs the STS error with what to check, then tries the next upstream you listed. [Upstream error messages](#upstream-error-messages) covers what the client receives when no upstream succeeds. A later upstream without `assume_role` would serve the request with its own credentials, so list one only if that is what you want.
* The gateway calls the regional STS endpoint `sts.<region>.amazonaws.com`, which its network must reach. For the FIPS endpoint, set `AWS_USE_FIPS_ENDPOINT=true` in the gateway's environment rather than `use_fips_endpoint` in an AWS config file.
* `assume_role` needs SigV4 source credentials: the gateway refuses to start when it's set beside `aws_bearer_token`.
* Without a [`groups` list](#send-each-team-to-its-own-upstream), every developer the gateway admits can use this upstream. To limit which models a developer can use, set `availableModels` in a [`managed`](#managed) policy.
* To keep a model served through the role from also being served from another account, give it a custom `id` whose `upstream_model` map has only this upstream's name. For such an `id`, the gateway skips every other upstream, so neither the request nor the token count for an aborted request can fail over to another account.
* A request for a built-in model name can still [reach this upstream](#multiple-upstreams), and the gateway signs it with the same role. List this upstream last unless its account should also serve those models.

This example gives one model a custom `id` that only the isolated upstream serves:

```yaml theme={null}
models:
  - id: restricted-claude-opus-4-8      # a custom id, not a built-in model name
    upstream_model:
      bedrock-isolated: us.anthropic.claude-opus-4-8   # the only upstream that serves it
```
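To keep built-in model names mostly on another account, list the isolated upstream last. In this sketch, `bedrock-shared` is a placeholder name, and the gateway's own role is assumed to hold the Bedrock permissions that upstream needs.

```yaml theme={null}
upstreams:
  - name: bedrock-shared               # hypothetical; tried first for built-in names
    provider: bedrock
    region: us-east-1
    auth: {}                           # assumption: this role can invoke Bedrock directly
  - name: bedrock-isolated             # last: gets built-in names only on failover
    provider: bedrock
    region: us-east-1
    auth: {}
    assume_role:
      role_arn: arn:aws:iam::222222222222:role/claude-gateway-bedrock
```

Requests for `restricted-claude-opus-4-8` skip `bedrock-shared`, because that model's `upstream_model` map names only `bedrock-isolated`.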

##### Per-developer AWS cost attribution

By default the gateway signs Bedrock requests with one credential, so AWS sees all developers' requests under a single IAM principal. Add `session_name: email` to the [`assume_role`](#bedrock-in-another-aws-account) block and the gateway signs each developer's model requests with their own assumed-role session, named by their email. The role can be in the gateway's own account.

Requires a gateway running Claude Code v2.1.281 or later. [Cost attribution on AWS](/docs/en/claude-apps-gateway-on-aws#cost-attribution) covers the IAM role and where AWS billing shows the sessions.

> [!NOTE]
>
> For per-developer attribution, set `assume_role` with `session_name` on every `bedrock` and [`mantle`](#amazon-bedrock-mantle-endpoint) upstream except those that use `aws_bearer_token`. Those [can't take `assume_role`](#bedrock-in-another-aws-account), so their requests stay under one principal.

```yaml theme={null}
upstreams:
  - provider: bedrock
    region: us-east-1
    auth: {}                           # the gateway's own role: it only calls STS
    assume_role:
      role_arn: arn:aws:iam::123456789012:role/claude-gateway-bedrock-user
      session_name: email              # or sub
```

Token-counting calls, and the one-token request that the gateway sends when it can't count, appear in AWS under the session `claude-apps-gateway`. In session names, a character other than ASCII letters, digits, and `_+,.@-` appears as `=XX` hex per UTF-8 byte. A name longer than 64 characters becomes a prefix plus a hash.
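These worked examples apply that escaping rule to made-up identities. The mapping is for illustration and isn't gateway configuration.

```yaml theme={null}
# Claim value: session name in AWS (hypothetical identities)
"alice@example.com": "alice@example.com"          # every character is allowed
"o'brien@example.com": "o=27brien@example.com"    # ' is byte 0x27
```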

To name sessions by user ID, set `session_name: sub`. If a developer's token lacks the claim that `session_name` names, their requests aren't sent through this upstream, and the operator log says to switch to `sub` or set [`oidc.email_claim`](#oidc).

#### Amazon Bedrock Mantle endpoint

The `mantle` provider sends inference to Amazon Bedrock's [Mantle endpoint](/docs/en/amazon-bedrock#use-the-mantle-endpoint). It requires Claude Code v2.1.283 or later on every gateway replica.

The example below puts Mantle first, with an Amazon Bedrock upstream behind it to serve every model the `models` field leaves out:

```yaml theme={null}
upstreams:
  - provider: mantle
    region: us-east-1
    models: [claude-opus-4-7, claude-haiku-4-5]   # required
    auth: {}                           # AWS default credential chain
  - provider: bedrock
    region: us-east-1
    auth: {}
```

The table below lists the fields specific to a `mantle` upstream.

| Field | Required | Description |
| - | - | - |
| `region` | Yes | AWS region. The gateway derives the endpoint from it as `https://bedrock-mantle.<region>.api.aws/anthropic`. |
| `models` | Yes | The models your AWS account has been granted on Mantle, named as clients send them, such as `claude-haiku-4-5`. Only requests for these models go to this upstream; requests for any other model skip to the next upstream. |
| `auth` | No | Takes the same keys as the [Amazon Bedrock](#amazon-bedrock) upstream's `auth` block. |
| `assume_role` | No | The role that this upstream's requests go through, with the same keys as [on a `bedrock` upstream](#bedrock-in-another-aws-account), including `session_name` for [per-developer attribution](#per-developer-aws-cost-attribution). Requires a gateway running Claude Code v2.1.318 or later. An earlier gateway exits at startup with `Unrecognized key(s) in object: 'assume_role'`. |
| `base_url` | No | Override the derived endpoint. Keep the `/anthropic` path at the end. |

Grant [Mantle's IAM actions](/docs/en/amazon-bedrock#use-the-mantle-endpoint) to this upstream's `assume_role` role if you set one, otherwise to the upstream's AWS identity.
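For per-developer attribution across both providers, a sketch might set the same `assume_role` block on each upstream. It assumes v2.1.318 or later and that the example role holds both Mantle's IAM actions and the Bedrock permissions.

```yaml theme={null}
upstreams:
  - provider: mantle
    region: us-east-1
    models: [claude-opus-4-7, claude-haiku-4-5]
    auth: {}                           # the gateway's own role: it only calls STS
    assume_role:
      # assumption: this role also has Mantle's IAM actions
      role_arn: arn:aws:iam::123456789012:role/claude-gateway-bedrock-user
      session_name: email
  - provider: bedrock
    region: us-east-1
    auth: {}
    assume_role:
      role_arn: arn:aws:iam::123456789012:role/claude-gateway-bedrock-user
      session_name: email
```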

For a Mantle model ID that the gateway doesn't know, add an entry to the top-level [`models:`](#models) block whose `upstream_model` maps this upstream's name to that ID. Then put that entry's `id` in this upstream's `models` field too.
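A minimal sketch of both steps, where the upstream name, `example-model`, and the Mantle model ID are all placeholders:

```yaml theme={null}
upstreams:
  - name: mantle-east                  # hypothetical name
    provider: mantle
    region: us-east-1
    models: [claude-haiku-4-5, example-model]   # includes the id defined under models
    auth: {}

models:
  - id: example-model                  # hypothetical name that clients send
    upstream_model:
      mantle-east: example-mantle-model-id      # placeholder for the real Mantle ID
```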

> [!WARNING]
>
> The gateway doesn't apply a [Bedrock guardrail](#apply-an-amazon-bedrock-guardrail) to requests it sends to Mantle. It refuses to start if you list a `mantle` upstream while any `bedrock` upstream sets `guardrail`.

For what Mantle's own error responses mean, see [Mantle endpoint errors](/docs/en/amazon-bedrock#mantle-endpoint-errors).

#### Claude Platform on AWS

Claude Platform on AWS serves the first-party Anthropic API on AWS infrastructure at `aws-external-anthropic.<region>.api.aws`. It uses first-party model IDs, honors `anthropic-beta` headers as sent, and serves `count_tokens`, so none of the Bedrock-specific translation applies. The `anthropicAws` provider requires Claude Code v2.1.198 or later; earlier gateway releases reject it at boot.

For the client-side deployment of the same platform, see [Claude Code on Claude Platform on AWS](/docs/en/claude-platform-on-aws). On the gateway, add an `anthropicAws` upstream:

```yaml theme={null}
upstreams:
  - provider: anthropicAws
    region: us-east-1
    workspace_id: wrkspc_...
    auth:
      api_key: ${ANTHROPIC_AWS_API_KEY}   # sent as x-api-key
    # OR SigV4 via the AWS default credential chain:
    # auth: {}
    # OR explicit SigV4 credentials:
    # auth:
    #   aws_access_key_id: ${AWS_ACCESS_KEY_ID}
    #   aws_secret_access_key: ${AWS_SECRET_ACCESS_KEY}
    # Override the derived endpoint:
    # base_url: https://aws-external-anthropic.us-east-1.api.aws
```

The platform runs in a separate AWS account from Amazon Bedrock, and SigV4 requests to it are signed for its own service name, `aws-external-anthropic`, so a Bedrock-scoped IAM role doesn't authorize them. An API key in `auth.api_key` takes precedence when SigV4 credentials are also set. An empty `auth` block uses the AWS SDK's default credential chain, the same chain the [Amazon Bedrock](#amazon-bedrock) upstream uses.

The table below lists the fields of an `anthropicAws` upstream.

| Field | Required | Description |
| - | - | - |
| `region` | Yes | AWS region, in lowercase letters, digits, and hyphens. The gateway derives the endpoint from it as `https://aws-external-anthropic.<region>.api.aws`. |
| `workspace_id` | Yes | Sent as a header on every request. The platform requires it. |
| `auth.api_key` | No | API key for the platform, sent as `x-api-key` rather than as a bearer token. The two auth modes are an API key and SigV4. |
| `auth.aws_access_key_id` / `auth.aws_secret_access_key` | No | Explicit SigV4 credentials. Setting one without the other fails at boot. `auth.aws_session_token` is accepted alongside them. |
| `base_url` | No | Override the derived endpoint. |

Because the platform resolves first-party model IDs, most built-in models route to it with no [`models:`](#models) block. To offer [Opus 5.6 or Sonnet 5.6](#offer-a-later-opus-or-sonnet), add the block. In each entry's `upstream_model` map, set the `anthropicAws` key to the first-party ID.
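A sketch of such an entry for Opus 5.6:

```yaml theme={null}
models:
  - id: claude-opus-5-6                # the model's built-in ID
    upstream_model:
      anthropicAws: claude-opus-5-6    # the first-party ID, not a Bedrock profile ID
```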

#### Claude Models on Google Cloud (Anthropic managed)

Claude Models on Google Cloud (Anthropic managed) is the Anthropic-operated Claude API, reached through your Google Cloud project. To send model requests to it, add an upstream with the `anthropicGoogleCloud` provider.

Before you add the upstream, upgrade your gateway replicas to Claude Code v2.1.307 or later and [set up the service in a Google Cloud project](https://platform.claude.com/docs/en/build-with-claude/claude-models-on-google-cloud/anthropic-managed#set-up-your-account). Grant `roles/claude.user` on that project to the identity that the gateway's Google credentials resolve to.

This example authenticates with Application Default Credentials:

```yaml theme={null}
upstreams:
  - provider: anthropicGoogleCloud
    project_id: example-prod
    workspace_id: wrkspc_01ABCDEFGHIJKLMN
    auth: {}                           # Google credentials, not an API key; {} uses Application Default Credentials
    # OR the path to a service account key file:
    # auth: { service_account_json: /secrets/sa.json }
```

Both `project_id` and `workspace_id` are required: `project_id` is the ID of the project where you set up the service, and you can [find the `wrkspc_` ID](https://platform.claude.com/docs/en/build-with-claude/claude-models-on-google-cloud/anthropic-managed#find-your-workspace-id) in the Claude Console.

#### Google Cloud Agent Platform

To send model requests to Google Cloud's Agent Platform, add an upstream with the `vertex` provider. For the client-side setup, see [Claude Code on Google Cloud](/docs/en/google-vertex-ai).

In this example, the empty `auth` block uses Application Default Credentials:

```yaml theme={null}
upstreams:
  - provider: vertex
    region: us-east5
    project_id: example-prod
    auth: {}                           # preferred: Application Default Credentials
    # OR a service account key file:
    # auth: { service_account_json: /secrets/sa.json }
    # Override the aiplatform endpoint for Private Service Connect:
    # base_url: https://us-east5-aiplatform-<endpoint-name>.p.googleapis.com/v1
```

Set `region: global` to use the [global endpoint for Google Cloud's Agent Platform](https://cloud.google.com/vertex-ai/generative-ai/docs/learn/locations) instead of a regional one. Google then routes each request to an available region, so you don't track per-region model availability. Setting a specific region pins every request to it.
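As a sketch, reusing the example project ID as a placeholder, only the `region` value changes:

```yaml theme={null}
upstreams:
  - provider: vertex
    region: global                     # Google picks an available region per request
    project_id: example-prod           # placeholder project ID
    auth: {}
```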

In Google Cloud, set up permissions, model access, and credentials for an Agent Platform upstream:

| Setup | How |
| - | - |
| IAM permissions | Grant the gateway's service account `roles/aiplatform.user` on the project, or a custom role with `aiplatform.endpoints.predict`. Enable Google Cloud's Agent Platform API (`aiplatform.googleapis.com`). |
| Model access | In Model Garden, enable the Claude models for your project. They publish to specific regions; check the model card for supported regions. |
| GKE (Workload Identity) | Bind a Google Cloud service account to the gateway's Kubernetes service account, and annotate the Kubernetes service account with `iam.gke.io/gcp-service-account: claude-gateway@<proj>.iam.gserviceaccount.com`. `auth: {}` picks it up. |
| Cloud Run / GCE | Set the service's service account to one with `roles/aiplatform.user`. `auth: {}` picks it up. |
| Anywhere else | `auth: { service_account_json: /secrets/sa.json }`, the path to a JSON key file mounted as a secret. The field takes a file path, not the key contents, so no `${file:…}` expansion is involved. |
| Anywhere else, with Workload Identity Federation | Set up [Workload Identity Federation](https://docs.cloud.google.com/iam/docs/workload-identity-federation), then create a credential configuration file with [`gcloud iam workload-identity-pools create-cred-config`](https://docs.cloud.google.com/sdk/gcloud/reference/iam/workload-identity-pools/create-cred-config). Put the file on the gateway, set `GOOGLE_APPLICATION_CREDENTIALS` to its path, and use `auth: {}`. If you chose a token file as the credential source, refresh that file before its token expires. |
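The GKE row's annotation can be sketched as a Kubernetes manifest. It assumes the binding between the two service accounts already exists; the name, namespace, and project are placeholders.

```yaml theme={null}
apiVersion: v1
kind: ServiceAccount
metadata:
  name: claude-gateway                 # hypothetical; set it as the pod's serviceAccountName
  namespace: claude                    # hypothetical namespace
  annotations:
    # assumption: this Google service account has roles/aiplatform.user on example-prod
    iam.gke.io/gcp-service-account: claude-gateway@example-prod.iam.gserviceaccount.com
```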

#### Microsoft Foundry

For the client-side Microsoft Foundry deployment, see [Claude Code on Microsoft Foundry](/docs/en/microsoft-foundry). On the gateway, add a `foundry` upstream:

```yaml theme={null}
upstreams:
  - provider: foundry
    resource: example-foundry          # https://example-foundry.services.ai.azure.com
    auth: { use_azure_ad: true }       # preferred: DefaultAzureCredential / Managed Identity
    # OR an API key:
    # auth:
    #   api_key: ${FOUNDRY_API_KEY}
```

`use_azure_ad: true` resolves through `DefaultAzureCredential`: Managed Identity on AKS, ACI, or App Service; the Azure CLI; or environment credentials. API keys work but are project-wide and don't rotate automatically. Microsoft Foundry's endpoint is derived from `resource:`; set the optional `base_url` to override it for sovereign clouds such as Azure Government.

In Azure, set up permissions, deployments, and credentials for a Microsoft Foundry upstream:

| Setup | How |
| - | - |
| RBAC | Grant the gateway's identity the `Foundry User` or `Cognitive Services User` role on the Microsoft Foundry resource. |
| Deployments | Microsoft Foundry uses admin-chosen deployment names, not canonical model IDs. Add a [`models:`](#models) block mapping each canonical ID to your deployment name. |
| AKS (workload identity) | Federate a User-Assigned Managed Identity with the cluster's OIDC issuer and bind it to the gateway's service account. `use_azure_ad: true` picks it up via `WorkloadIdentityCredential`. |
| ACI / App Service | Enable system-assigned or user-assigned managed identity on the resource. `use_azure_ad: true` picks it up. |
| Anywhere else | `auth: { api_key: "${FOUNDRY_API_KEY}" }`. Quote `${…}` inside `{ }`. |
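The Deployments row can be sketched like this, assuming an upstream with no `name` field is keyed by its provider, `foundry`. The deployment names are placeholders for the ones your admin chose.

```yaml theme={null}
models:
  - id: claude-opus-4-8                # canonical ID that clients send
    upstream_model:
      foundry: opus-prod-deployment    # hypothetical deployment name
  - id: claude-haiku-4-5
    upstream_model:
      foundry: haiku-prod-deployment   # hypothetical deployment name
```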

#### Static headers on upstream requests

To add fixed headers to the requests the gateway sends to one upstream, set `headers:` on that upstream. Use it when a proxy you run in front of the provider routes or attributes traffic by a header. The provider receives the headers too unless your proxy removes them.

`headers:` requires Claude Code v2.1.277 or later on every gateway replica.

This example reaches a `provider: vertex` upstream through a proxy at `upstream-proxy.internal.example.com`. It sets the `x-source` header the proxy reads, and sends a token from the `PROXY_TOKEN` environment variable as `x-proxy-token`:

```yaml theme={null}
upstreams:
  - provider: vertex
    region: us-east5
    project_id: example-prod
    base_url: https://upstream-proxy.internal.example.com/v1
    auth: {}
    headers:
      x-source: claude-apps-gateway
      x-proxy-token: ${PROXY_TOKEN}
```

Values are printable ASCII text with no space at either end. Quote a number, `true`, or `false` so YAML reads it as text.

To keep a secret out of the config file, use [secret expansion](#secret-expansion) to load the value from an environment variable with `${VAR}` or from a file with `${file:/path}`. A `${VAR}` that resolves to an empty value stops the gateway from starting.
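This sketch combines the quoting rule with a file-based secret. The `x-tenant-id` and `x-audit` headers and the secret path are placeholders.

```yaml theme={null}
upstreams:
  - provider: vertex
    region: us-east5
    project_id: example-prod
    base_url: https://upstream-proxy.internal.example.com/v1
    auth: {}
    headers:
      x-proxy-token: ${file:/secrets/proxy-token}   # hypothetical mounted secret
      x-tenant-id: "42"                # hypothetical header; quoted so it isn't a number
      x-audit: "true"                  # hypothetical header; quoted so it isn't a boolean
```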

This table shows which requests to an upstream carry its headers:

| Request the gateway sends to this upstream | Carries `headers:` |
| - | - |
| `/v1/messages`, streaming or not, on any provider, and `/v1/messages/count_tokens` on a provider other than `bedrock` | Yes |
| A request that failed over from another upstream | Yes, this upstream's `headers:` only |
| Amazon Bedrock's `CountTokens` call, for `/v1/messages/count_tokens` and for a request the client abandoned | No. Have your proxy pass `/model/{id}/count-tokens` without these headers. |
| The Workload Identity Federation token exchange | No |

On an Amazon Bedrock or Claude Platform on AWS upstream that signs requests with AWS SigV4, these headers are part of the signature, so your proxy must pass them through unchanged.

If you set a header name that the gateway reserves, the gateway refuses to start, and the startup error names the header. Reserved names include:

* `authorization` and `x-api-key`
* `host`, `content-type`, and `user-agent`
* Any name starting with `anthropic-`, `x-goog-`, `x-amz-`, or `x-amzn-`

#### Multiple upstreams

To fail over across regions, accounts, or providers, list more than one upstream. The gateway tries them in order and moves to the next one on [a response that fails over](#upstreams). Multiple upstreams of the same provider must set a distinct `name:`.

While an upstream is down, the gateway still tries it for every request that reaches it, and waits for the attempt to fail before moving on.

How long the gateway waits for a response to start depends on the provider:

* **`provider: anthropic` upstreams**: [`timeouts.upstream_ttfb_ms`](#http-tuning), 120 seconds by default
* **Other providers**: up to one hour. To shorten that wait for streaming requests, set `timeouts.upstream_ttfb_ms` on gateway v2.1.295 or later. Non-streaming model requests wait up to one hour either way.
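
A minimal sketch of a shorter wait, assuming `timeouts` is a top-level block as the dotted key name suggests. The 30-second value is illustrative, so choose one above your provider's normal time to first byte:

```yaml theme={null}
timeouts:                    # assumed top-level block
  upstream_ttfb_ms: 30000    # illustrative: stop waiting after 30 seconds
```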

This example routes a provisioned-throughput Amazon Bedrock allotment first, overflows to on-demand and a second account, and falls back to the Anthropic API last:

```yaml theme={null}
upstreams:
  # Primary: provisioned throughput in your home region.
  - name: bedrock-pt
    provider: bedrock
    region: us-east-1
    auth: {}
  # Overflow: on-demand cross-region.
  - name: bedrock-od
    provider: bedrock
    region: us-west-2
    auth: {}
  # Different account: a separate Bedrock allotment via static keys.
  - name: bedrock-acct2
    provider: bedrock
    region: us-east-1
    auth:
      aws_access_key_id: ${ACCT2_AKID}
      aws_secret_access_key: ${ACCT2_SK}
  # Last resort: direct Anthropic API.
  - name: anthropic-fallback
    provider: anthropic
    auth:
      api_key: ${ANTHROPIC_API_KEY}

# Per-upstream model IDs are keyed on the upstream's `name:`.
models:
  - id: claude-opus-4-8
    label: Claude Opus 4.8
    upstream_model:
      bedrock-pt: arn:aws:bedrock:us-east-1:111111111111:provisioned-model/abcdef
      bedrock-od: us.anthropic.claude-opus-4-8
      bedrock-acct2: us.anthropic.claude-opus-4-8
      anthropic-fallback: claude-opus-4-8
```

Common routing choices map to these settings:

| Lever | How |
| - | - |
| Different regions | One Amazon Bedrock upstream per region, each with its own `region:`. For non-US or [AWS GovCloud (US)](#aws-govcloud-us) regions, use a [`models:`](#models) block. |
| Different accounts | One Amazon Bedrock upstream per account. The default chain (`auth: {}`) uses the pod's identity; for a second account, add [`assume_role`](#bedrock-in-another-aws-account) to reach it with short-lived credentials, or set explicit credentials or a bearer token in `auth:`. |
| Different teams | Give each team's upstream a `groups` list, so that only developers in those IdP groups reach it. See [Send each team to its own upstream](#send-each-team-to-its-own-upstream). |
| Provisioned throughput | Map the model to the provisioned-throughput ARN in `models:` for that upstream's name. Other upstreams keep the on-demand ID, so provisioned capacity is exhausted before failing over. |
| VPC / FIPS endpoints | Set `base_url:` on the upstream to your VPC endpoint or FIPS endpoint URL. |
| Model-scoped routing | A custom model `id`, one that isn't a built-in Claude model, skips the upstreams absent from its `upstream_model:` map. An upstream with a `models` list, which a [`mantle` upstream](#amazon-bedrock-mantle-endpoint) must have, is tried only for those models. |
| Built-in model routing | For a built-in model, the gateway tries each upstream that has no `models` or `groups` list in order, and uses the provider's default ID where the `upstream_model:` map has no entry. When the provider has a default ID for the model, the map changes which ID an upstream receives, not whether the upstream is tried. |
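
As a sketch of model-scoped routing, this fragment defines a custom ID that maps to one of two upstreams. The upstream names and the `east-only-opus` ID are hypothetical:

```yaml theme={null}
upstreams:
  - name: bedrock-east          # hypothetical name
    provider: bedrock
    region: us-east-1
    auth: {}
  - name: bedrock-west          # hypothetical name
    provider: bedrock
    region: us-west-2
    auth: {}

models:
  - id: east-only-opus          # hypothetical custom ID, not a built-in model
    upstream_model:
      bedrock-east: us.anthropic.claude-opus-4-8
      # No bedrock-west entry, so this ID skips that upstream.
```

A request for the built-in `claude-opus-4-8` would still try both upstreams in order.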

Failing over between cloud providers, or to the direct Anthropic API, changes which agreement, geography, and other terms govern the request.

#### Send each team to its own upstream

To send each team's requests to its own AWS account or Google Cloud project, list one upstream per team and give each one a `groups` list. Only developers in a listed IdP group reach that upstream, on the first try and on [failover](#multiple-upstreams). Every provider supports `groups`. Requires Claude Code v2.1.314 or later on every gateway replica.

This example gives the `payments-eng` and `search-eng` groups an AWS account each, and adds an upstream with no `groups` list that every developer can use:

```yaml theme={null}
upstreams:
  - name: bedrock-payments
    provider: bedrock
    region: us-east-1
    auth: {}
    assume_role:
      role_arn: arn:aws:iam::111111111111:role/claude-gateway-bedrock
    groups: [payments-eng]
  - name: bedrock-search
    provider: bedrock
    region: us-east-1
    auth: {}
    assume_role:
      role_arn: arn:aws:iam::222222222222:role/claude-gateway-bedrock
    groups: [search-eng]
  - name: bedrock-shared               # no groups: open to everyone, so listed last
    provider: bedrock
    region: us-east-1
    auth: {}
```

With the example config, each developer's requests start at the first upstream in their row and move to the next on failover:

| Developer's groups | Upstreams, in order |
| - | - |
| `payments-eng` | `bedrock-payments`, then `bedrock-shared` |
| `search-eng` | `bedrock-search`, then `bedrock-shared` |
| `payments-eng` and `search-eng` | `bedrock-payments`, then `bedrock-search`, then `bedrock-shared` |
| Neither | `bedrock-shared` |

When a team's upstream denies the requested model with a `403` that [fails over](#upstreams), the gateway tries the next upstream in that team's row that serves the model.

To keep a team on one upstream, give every upstream a `groups` list, and make sure no other upstream lists a group that the team's developers are in. That team then has no failover, and requests from developers in no listed group [fail with a `400`](#what-happens-when-a-developer-is-in-no-listed-group).
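
A minimal sketch of that setup, assuming no `payments-eng` developer is also in `general-eng`. The `general-eng` group and the `bedrock-general` name are hypothetical:

```yaml theme={null}
upstreams:
  - name: bedrock-payments
    provider: bedrock
    region: us-east-1
    auth: {}
    assume_role:
      role_arn: arn:aws:iam::111111111111:role/claude-gateway-bedrock
    groups: [payments-eng]      # the only upstream this team can reach
  - name: bedrock-general       # hypothetical name
    provider: bedrock
    region: us-east-1
    auth: {}
    groups: [general-eng]       # hypothetical group; assumed not to overlap payments-eng
```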

To get each developer to the upstream you intend, write entries that match exactly and put open upstreams last:

* **Entries**: write each group exactly as your IdP sends it in the [groups claim](#oidc), which [`match.groups`](#managed) also reads. The gateway doesn't check entries against your IdP, so a misspelled group loads without a warning.
* **Order**: put an upstream that has no `groups` list last. It serves everyone, so listed earlier it takes a team's requests ahead of that team's own upstream.

To offer a model that only one team's upstream has, list it in [`models`](#models) under a custom ID that maps to that upstream alone. If the gateway also offers its built-in ID, other developers can [start on it by default](#which-opus-and-sonnet-versions-developers-get), and their requests can fail.
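
For example, a sketch along these lines would offer a model on the `bedrock-payments` upstream alone. The `payments-opus` ID, the label, and the choice of model are hypothetical:

```yaml theme={null}
models:
  - id: payments-opus                # hypothetical custom ID
    label: Opus (payments team)      # hypothetical label
    upstream_model:
      bedrock-payments: us.anthropic.claude-opus-4-8   # the only upstream mapped
```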

> [!WARNING]
>
> Before you roll back to a gateway earlier than v2.1.314, remove each upstream that has a `groups` list, along with every `upstream_model` key or pricing override that names it. Keep at least one upstream. If you remove only the `groups` key, that upstream is open to every developer. A key or override that still names a removed upstream stops the gateway from starting, with `references unknown upstream`.

##### What happens when a developer is in no listed group

If every upstream has a `groups` list, a developer in none of those groups sees this error, and the gateway contacts no provider:

```text theme={null}
API Error: 400 you aren't in a group that can use this gateway. Ask your administrator to add you to one
```

Add the developer to a listed group in your IdP, or add an upstream with no `groups` list.

The gateway reads a developer's groups again at each token refresh. If your IdP omits groups from a refresh, the developer then has no groups. If you set [`oidc.allowed_groups`](#oidc), the session ends. Otherwise, their requests move to an upstream with no `groups` list, or fail with that error when every upstream has one.

If your IdP's userinfo endpoint returns the groups claim and you haven't set `oidc.google_groups`, set [`oidc.userinfo_fallback`](#oidc) to `true` to fill in the groups from that endpoint.
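
A minimal sketch, assuming the rest of the `oidc` block is already configured and `google_groups` is unset:

```yaml theme={null}
oidc:
  # Existing issuer, client, and claim settings are assumed and omitted here.
  userinfo_fallback: true   # fill in groups from the IdP's userinfo endpoint
```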

## Optional sections

A `gateway.yaml` file can also include these sections.

### `login_notice`

To show developers a notice when they sign in, set the top-level `login_notice` key to the notice text, up to 500 characters. This example says who the gateway is for and where to ask for access:

```yaml theme={null}
login_notice: This gateway is for Example Corp staff. For access questions, email it-help@example.com.
```

Developers see the text under `Notice from <gateway hostname>` on the gateway's verification page in the browser and on the interactive sign-in screen in the terminal. The notice appears before sign-in, so anyone who can reach the gateway can read it.

Requires Claude Code v2.1.319 or later on every gateway replica, and also on the developer's machine for the terminal screen.

### `admin`

The `admin` block enables `/v1/organizations/spend_limits`, which mirrors Anthropic's public Admin API, and per-developer spend enforcement on `/v1/messages`. See [Spend limits](/docs/en/claude-apps-gateway-spend-limits) for how caps are set and enforced. This section covers the `gateway.yaml` keys that turn the feature on and tune it.

```yaml theme={null}
admin:
  # Named static API keys for the admin endpoints, sent as x-api-key.
  # The id appears in the audit log as admin-key:<id> so each key is
  # attributable. Array for rotation: add the new key, roll clients,
  # remove the old.
  write_keys:
    - { id: terraform, key: "${GATEWAY_ADMIN_WRITE_KEY_TF}" }
    - { id: ci,        key: "${GATEWAY_ADMIN_WRITE_KEY_CI}" }
  read_keys:
    - { id: reporting, key: "${GATEWAY_ADMIN_READ_KEY}" }
  # IdP groups granted full admin via the normal gateway JWT (no API key).
  admin_groups: [platform-finops]
  blocked_message: request an increase at https://go.example.com/claude-limits
  # Try eng-platform's pooled budget first, then eng-all's, then any other group's.
  pooled_conflict_rule: priority_list
  pooled_priority_order: [eng-platform, eng-all]
```

The `admin` block takes these fields:

| Field | Required | Description |
| - | - | - |
| `write_keys` | No | Array of `{id, key}`. An `x-api-key` matching one of these can list, set, and delete spend limits. Key values must be at least 32 characters; `id`s must be unique across `read_keys` and `write_keys`. |
| `read_keys` | No | Array of `{id, key}`. Read-only: every `GET` endpoint, including listing caps, fetching one by ID, and reading [`/effective`](/docs/en/claude-apps-gateway-spend-limits#%2Feffective) and [`/audit`](/docs/en/claude-apps-gateway-spend-limits#%2Faudit). |
| `admin_groups` | No | IdP group names. A gateway JWT whose `groups` claim includes one of these has full admin access, read and write, and audits as `oidc:<sub>`. Use this for human admins; use API keys for machines. An empty entry in this list stops the gateway at boot. See [Matcher values that stop the gateway at boot](#matcher-values-that-stop-the-gateway-at-boot). |
| `blocked_message` | No | Appended verbatim to the `429 billing_error` a blocked developer sees. Write the whole instruction, such as a URL or a Slack channel. When unset, the gateway sends only the default message. See [How enforcement works](/docs/en/claude-apps-gateway-spend-limits#how-enforcement-works). |
| `audit_retention_days` | No | Default `365`. Older `admin_audit` rows are swept. |
| `spend_retention_months` | No | Default `13`. `spend` counter rows older than this are swept. The default keeps a full year plus the current partial month for year-over-year reporting. |
| `identity_retention_days` | No | Default `90`. Last-seen TTL for `principal_emails` rows, which hold each developer's email, display name, and groups (PII). Deliberately shorter than spend retention so a deprovisioned identity ages out while its spend counters remain. |
| `group_limit_mode` | No | `min` (default) or `max`. When a developer is in several groups with caps, `min` enforces the most restrictive and `max` the least. Used by both enforcement and `/effective`. |
| `pooled_conflict_rule` | No | `default_order` (default) or `priority_list`. The order the gateway tries a developer's pooled budgets in. See [Pooled budget order](#pooled-budget-order). Requires v2.1.319 or later. |
| `pooled_priority_order` | With `priority_list` | Up to 50 group names, each listed once and spelled as your IdP sends it. The groups whose pooled budgets the gateway tries first. See [Pooled budget order](#pooled-budget-order). Requires v2.1.319 or later. |
| `billing_group_tag` | No | A short label, such as `team`. Turns on [logging spend by group](/docs/en/claude-apps-gateway-spend-limits#log-spend-by-group). Requires v2.1.327 or later. |
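
As a sketch of the retention and group settings, this fragment overrides several defaults. The values are illustrative, not recommendations:

```yaml theme={null}
admin:
  admin_groups: [platform-finops]
  audit_retention_days: 730      # illustrative; default 365
  spend_retention_months: 25     # illustrative; default 13
  identity_retention_days: 30    # illustrative; default 90
  group_limit_mode: max          # least restrictive group cap applies; default min
  billing_group_tag: team        # logs spend by group; needs v2.1.327 or later
```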

#### Pooled budget order

A pooled budget is one monthly limit that a whole group spends against. To set one, add `pooled_budget` to the [request that sets the group's monthly cap](/docs/en/claude-apps-gateway-spend-limits#set-a-cap), as in `"pooled_budget": {"amount": "500000"}` for \$5,000 (the amount is in cents). The request also takes the group's `scope`, `"period": "monthly"`, and `amount`, which remains each member's own cap.

For a developer in several such groups, each request counts against the first budget whose spend is below its limit, and is refused when every budget is used up. `pooled_conflict_rule` sets the order the gateway tries the budgets in:

* **`default_order`**: the largest limit first, and equal limits in ascending group-name order
* **`priority_list`**: the budgets of the groups in `pooled_priority_order`, in list order, then the other groups' budgets by group name

If you list groups without `pooled_conflict_rule: priority_list`, the gateway ignores the list and logs a warning at boot.
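
To see how the two rules differ, suppose a developer is in three groups with pooled budgets. The `design` group and all three limits are hypothetical:

```yaml theme={null}
# Hypothetical budgets: eng-all $10,000, eng-platform $5,000, design $5,000.
#
# default_order tries:  eng-all, design, eng-platform
#   (largest first, then the two equal limits by name)
# priority_list tries:  eng-platform, eng-all, design
#   (listed groups first, in list order, then the rest by name)
admin:
  admin_groups: [platform-finops]
  pooled_conflict_rule: priority_list
  pooled_priority_order: [eng-platform, eng-all]
```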

### `enforcement`

The `enforcement` block controls how spend-limit checks behave when the store is unavailable.

| Field | Required | Description |
| - | - | - |
| `fail_closed_on_error` | No | Default `false`: spend enforcement fails open on a Postgres outage, so inference stays up. Set `true` to fail closed: while the store is unreachable, the gateway blocks every developer, not only those over their cap. Setting `true` requires an [`admin:`](#admin) block. |
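
A minimal sketch of fail-closed enforcement, assuming an `admin` block with only `admin_groups` suits your deployment:

```yaml theme={null}
admin:
  admin_groups: [platform-finops]   # assumed minimal admin block, required for fail-closed
enforcement:
  fail_closed_on_error: true        # block requests while the store is unreachable
```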

### `pricing`

The `pricing` block tells the spend meter what to charge instead of USD list price, so caps and [`/effective`](/docs/en/claude-apps-gateway-spend-limits#%2Feffective) reflect your contracted rates. Amounts stay in USD and remain an estimate.

The block has two prerequisites:

* Claude Code v2.1.227 or later on the gateway server. Earlier versions reject the unknown key at boot.
* An [`admin:`](#admin) block or, in v2.1.268 or later, a [`managed:`](#managed) block with at least one policy.

This example sets Sonnet 4.6 rates for the `bedrock-eu` upstream, then meters every amount at 85%:

```yaml theme={null}
pricing:
  multiplier: 0.85
  overrides:
    - upstream: bedrock-eu
      model: claude-sonnet-4-6
      input: 3.30
      output: 16.50
      cache_read: 0.33
      cache_write: 4.125
```

The block takes two fields:

| Field | Required | Description |
| - | - | - |
| `multiplier` | No | Default `1`. The meter multiplies every metered amount by this, whether list-priced or overridden, so `0.85` bills 85% of the price. Must be greater than 0 and at most 10, and a value above 1 is a [markup](#mark-prices-up). |
| `overrides` | No | Rows of `{upstream, model, input, output, cache_read, cache_write_5m, cache_write_1h}` in USD per million tokens. Each rate must be greater than 0 and at most 10000. |

Each `overrides` row needs all five rates, except that the legacy `cache_write` fills in whichever cache write rate isn't set. Before v2.1.334, use `cache_write` in place of the two cache write keys.

To set Haiku 5.5's [long-prompt rates](/docs/en/claude-apps-gateway-spend-limits#long-prompt-rates), add a `long_prompt` block to its row, containing `above_prompt_tokens: 100000`, `input`, `output`, `cache_read`, `cache_write_5m`, and `cache_write_1h`. Requires v2.1.334 or later.
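
This sketch shows a row with both cache write keys and a `long_prompt` block. The rates are Haiku 5.5's Claude API list prices, standing in for your contracted rates:

```yaml theme={null}
pricing:
  overrides:
    - upstream: bedrock-eu
      model: claude-haiku-5-5        # ID for Haiku 5.5
      input: 0.10                    # list rates, USD per million tokens
      output: 0.50
      cache_read: 0.01
      cache_write_5m: 0.125
      cache_write_1h: 0.20
      long_prompt:
        above_prompt_tokens: 100000
        input: 0.50                  # list long-prompt rates
        output: 2.50
        cache_read: 0.05
        cache_write_5m: 0.625
        cache_write_1h: 1.00
```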

#### How the meter matches an override row

An override row replaces list price for one model on one upstream. Set the `upstream` field to an [`upstreams[].name`](#upstreams) value. For per-region rates, give each region its own named upstream and one row per upstream.

In the `model` field, write one of these:

* **A built-in ID**, such as `claude-sonnet-4-6`: covers every dated form, regional Amazon Bedrock form, or Google Cloud's Agent Platform form the meter prices as that model
* **Any other string**, such as an alias or an inference-profile ARN: matches the ID the client sent or the string sent upstream, case-insensitively

Two rows for one upstream that name the same model fail boot. That includes two spellings of one built-in model, such as `claude-sonnet-4-6` and `us.anthropic.claude-sonnet-4-6`.

When several rows match a request, the meter picks the most specific one, in this order:

1. The row whose `model` is the exact string sent upstream
2. The row matching the exact ID the client sent
3. The row naming the built-in model

A row's rates also replace the higher [fast mode](/docs/en/fast-mode#understand-the-cost-tradeoff) rate, so fast and standard requests meter at the same rates. Web-search requests stay at the \$0.01 list price, times the multiplier.
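
As a sketch of the matching order, this fragment has two rows that can match the same request. The ARN and its rates are hypothetical, and the sketch assumes the meter treats the ARN as an ordinary string rather than another spelling of the built-in model:

```yaml theme={null}
models:
  - id: claude-sonnet-4-6
    upstream_model:
      # Hypothetical ARN; this is the string sent upstream.
      bedrock-eu: arn:aws:bedrock:eu-west-1:111111111111:application-inference-profile/abcdef

pricing:
  overrides:
    # Matches the exact string sent upstream, so it takes precedence.
    - upstream: bedrock-eu
      model: arn:aws:bedrock:eu-west-1:111111111111:application-inference-profile/abcdef
      input: 3.00          # placeholder rates
      output: 15.00
      cache_read: 0.30
      cache_write: 3.75
    # Names the built-in model, so it applies only when no more specific row matches.
    - upstream: bedrock-eu
      model: claude-sonnet-4-6
      input: 3.30
      output: 16.50
      cache_read: 0.33
      cache_write: 4.125
```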

#### Mark prices up

To meter more than the provider charges, for example at an internal chargeback rate, set `multiplier` above 1, up to 10. Requires Claude Code v2.1.271 or later on every gateway replica.

This example meters every request at 120% of the price:

```yaml theme={null}
pricing:
  multiplier: 1.2
```

With an [`admin:`](#admin) block, the markup also applies to spend limits. The meter counts 120% of the price, so developers reach their caps sooner: a \$120 cap is reached after \$100 of usage at the unmarked price.

If the gateway also [sends the rates to signed-in clients](#send-the-rates-to-signed-in-clients), developers need Claude Code v2.1.271 or later to see the markup.

#### Send the rates to signed-in clients

With v2.1.268 or later on the gateway server, the gateway also puts the rates from `pricing` into the [`managed`](#managed) policies it serves, as the [`modelPricing`](/docs/en/settings-reference#modelpricing) managed setting.

Developers matched by a policy then see the `pricing` rates in `/usage`, the status line, and OpenTelemetry. A developer who matches no policy receives no managed settings, so their figures stay at list price. Clients apply the setting in Claude Code v2.1.242 or later.

* **What the gateway adds**: unless a policy's `cli` block already sets `modelPricing`, the gateway adds the `multiplier` and, for every model ID a client can request, the override row of the first upstream that serves that ID. A rate that only a failover upstream charges stays on the gateway.
* **Upstreams with a [`groups` list](#send-each-team-to-its-own-upstream)**: when one is the first upstream that serves a model ID, the gateway adds no row for that ID. Developers then see Claude Code's own rate for that ID, which is the model's standard rate when Claude Code recognizes the ID, times the `multiplier`.
* **Opt one policy out**: set `modelPricing` to `{}` in that policy's `cli` block, and its developers stay at list price.
* **Keep a policy's own rates**: a policy whose `cli` block sets `modelPricing` with its own `multiplier` or `overrides` keeps that `modelPricing` whole, and the gateway adds no rates of its own to it.
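
A minimal sketch of opting one policy out, where the `finance-reviewers` group is hypothetical:

```yaml theme={null}
pricing:
  multiplier: 0.85
managed:
  policies:
    - match: { groups: [finance-reviewers] }   # hypothetical group
      cli:
        modelPricing: {}     # these developers see list price
    - match: {}
      cli:
        # No modelPricing here, so the gateway adds the 0.85 multiplier.
        availableModels: [claude-opus-4-8, claude-sonnet-4-6]
```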

### `models`

The `models` block is an optional admin-curated model list, served at `/v1/models` and used to translate model IDs per upstream. It is required for non-US and [AWS GovCloud (US)](#aws-govcloud-us) Amazon Bedrock regions, Amazon Bedrock provisioned-throughput ARNs, and Microsoft Foundry deployment names.

This example maps one model to its ID on three upstreams:

```yaml theme={null}
auto_include_builtin_models: true   # false: expose only the list below
models:
  - id: claude-opus-4-8
    label: Claude Opus 4.8
    # description: optional text shown in clients that surface it
    upstream_model:
      anthropic: claude-opus-4-8
      bedrock: us.anthropic.claude-opus-4-8   # or an inference-profile ARN
      foundry: your-opus-deployment-name
```

Each key under `upstream_model` must match the `name` of a configured upstream, which defaults to the provider name. A key that matches no upstream fails boot, so omit the lines for providers you don't use.

To let developers use the `fable` alias with `auto_include_builtin_models: false`, add a `claude-fable-5` entry to the model list. That's the ID that the [alias](/docs/en/model-config#fable-alias-resolution) resolves to for developers signed in to the gateway. If the list has no Fable 5 entry, their messages fail with an error that starts with `API Error: 400 model claude-fable-5 is not in the operator's model allowlist`.
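
A sketch of such an entry, assuming one `anthropic` upstream that accepts `claude-fable-5` as its model ID. The label text is hypothetical:

```yaml theme={null}
auto_include_builtin_models: false
models:
  - id: claude-fable-5            # the ID the fable alias resolves to
    label: Claude Fable 5         # hypothetical label
    upstream_model:
      anthropic: claude-fable-5   # assumed upstream ID
```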

#### Offer Opus 5.6 or Sonnet 5.6

To offer Opus 5.6 or Sonnet 5.6, follow these steps, even when the `auto_include_builtin_models` setting is on:

1. Run Claude Code v2.1.354 or later on the gateway server.
2. List the model in the `models` block by its built-in ID, before any older Opus or Sonnet entries.
3. If an [upstream's own list](#multiple-upstreams) or a [policy's](#managed) `availableModels` list excludes the model, add the model to that list.

This `gateway.yaml` example lists Opus 5.6 before an older Opus and maps both to their Amazon Bedrock IDs:

```yaml theme={null}
models:
  - id: claude-opus-5-6
    upstream_model:
      bedrock: us.anthropic.claude-opus-5-6
  - id: claude-opus-4-8
    upstream_model:
      bedrock: us.anthropic.claude-opus-4-8
```

Until you list the model, requests for it fail with a 400 error that says the model `is not in the operator's model allowlist`.

#### Default models for gateway sessions

Developers who sign in to the gateway through `/login` start on Opus, as they do on [Claude Enterprise](/docs/en/model-config#default-model-setting) plans. From Claude Code v2.1.352, the default is the newest Opus that the gateway offers, and the `sonnet` alias uses the newest Sonnet. Before v2.1.352, developers start on Opus 4.7.

Before developers update Claude Code, check that your policies and provider account allow the newest Opus and Sonnet that the gateway offers, or [pin other versions](#pin-opus-and-sonnet-versions-for-gateway-sessions). Otherwise, requests can fail.

The models that your gateway offers can change the default:

* **You list an Opus in the `models` block**: developers get the newest one that you list by its built-in ID, from Opus 4.7 on. List newer versions first, or Claude Code can skip them. The same rules apply to Sonnet, from Sonnet 4.6 on.
* **You list no Opus**: with the [`auto_include_builtin_models`](#models) setting on, developers can move to newer versions as you upgrade the gateway. To offer Opus 5.6 or Sonnet 5.6, [list the model](#offer-a-later-opus-or-sonnet).
* **The gateway offers no Opus**: developers start on Sonnet.

A [default model](/docs/en/model-config#setting-your-model), a [policy](#start-sessions-on-a-model-the-policy-allows), or an upstream's [`models` list](#multiple-upstreams) can also change which model developers get.

#### Pin Opus and Sonnet versions for gateway sessions

To keep developers on specific Opus and Sonnet versions, or to use custom IDs, set `ANTHROPIC_DEFAULT_OPUS_MODEL` and `ANTHROPIC_DEFAULT_SONNET_MODEL` in their [managed settings](/docs/en/managed-settings).

This example keeps developers on Opus 4.7 and Sonnet 4.6:

```json theme={null}
{
  "env": {
    "ANTHROPIC_DEFAULT_OPUS_MODEL": "claude-opus-4-7",
    "ANTHROPIC_DEFAULT_SONNET_MODEL": "claude-sonnet-4-6"
  }
}
```

### `managed`

The `managed` block defines role-based access policies keyed on IdP groups or email domain. The gateway evaluates policies in order. By default, it selects the first match and merges it onto the `match: {}` catch-all base. A user who matches two role policies gets only the first, so the second policy's deny rules don't apply unless you [apply every matching policy](#apply-every-matching-policy).

This example limits contractors to one model and denies them `WebFetch` and `WebSearch`:

```yaml theme={null}
managed:
  policies:
    # Specific groups first.
    - match: { groups: [eng-contractors] }
      cli:
        availableModels: [claude-sonnet-4-6]
        permissions: { deny: ["WebFetch", "WebSearch"] }
    # Default catch-all last: matches everyone who authenticated.
    - match: {}
      cli:
        availableModels: [claude-opus-4-8, claude-sonnet-4-6, claude-haiku-4-5]
        # Make the Default option in /model resolve inside each policy's
        # list. The eng-contractors policy inherits enforceAvailableModels.
        enforceAvailableModels: true
```

A `match: {}` catch-all, conventionally listed last, is treated as a base layer. Every other policy inherits any key it doesn't set from the catch-all, so per-role entries only need to list what differs from the org default. The merge rules depend on the key type:

* **Allow-lists**: `availableModels` and `permissions.allow`. A specific policy's list fully replaces the base's.
* **Deny-lists and hook arrays**: these take the union of base and policy:
  * `permissions.deny` and `permissions.ask`
  * `disabledMcpjsonServers` and `deniedMcpServers`
  * `blockedMarketplaces` and `deniedModels`
  * The `hooks` event-type arrays
* **Record-typed keys**: `env`, `modelOverrides`, and `skillOverrides`. These shallow-merge, so a per-role `env` block overrides keys it sets and inherits the rest from the base.
* **`sandbox`**: when you set a `sandbox` block in a policy other than `match: {}`, copy the rest of the catch-all's `sandbox` block into it, because yours replaces the catch-all's.
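
As a sketch of these merge rules, the comments show what a member of the role policy would receive. The `data-eng` group and the `EXAMPLE_*` variable names are hypothetical:

```yaml theme={null}
managed:
  policies:
    - match: { groups: [data-eng] }            # hypothetical group
      cli:
        availableModels: [claude-opus-4-8]     # replaces the base list
        permissions: { deny: ["WebSearch"] }   # union with base: WebSearch and WebFetch
        env:
          EXAMPLE_REGION: eu                   # overrides the base; EXAMPLE_TEAM is inherited
    - match: {}
      cli:
        availableModels: [claude-sonnet-4-6]
        enforceAvailableModels: true           # inherited by data-eng
        permissions: { deny: ["WebFetch"] }
        env:
          EXAMPLE_REGION: us                   # hypothetical variable
          EXAMPLE_TEAM: default                # hypothetical variable
```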

`availableModels` is also enforced server-side at `/v1/messages`, so a denied model returns `400` regardless of what the client sends. An empty list denies every model. The check also covers the model a session starts on before the developer picks one, so [start sessions on a model the policy allows](#start-sessions-on-a-model-the-policy-allows).

A request with a malformed `model` value fails at the gateway with a `400` and one of these messages:

* **`model is required`**: the value is missing or empty. Requires gateway v2.1.228 or later.
* **`model must be a string`**: the value isn't a string. Requires gateway v2.1.221 or later.

This table shows which users each form of the `match` block selects:

| Matcher | Behavior |
| - | - |
| `match: {}` | Matches every authenticated user. |
| `match: { groups: [a, b] }` | Matches if the JWT's `groups` claim contains any of the listed groups. Case-sensitive: groups must match the IdP's exact casing. |
| `match: { email_domain: example.com }` | Matches the part after the last `@` in the JWT's `email` claim, case-insensitive. Accepts one domain per policy. |
| `match: { groups: [a], email_domain: example.com }` | Matches only if both conditions match. |

An authenticated user who matches no policy gets the gateway's defaults, which means every model in the catalog and no managed settings. Add a `match: {}` catch-all last if you want a guaranteed default policy.

Put organization-wide deny rules in the `match: {}` policy, because a group policy matches only users whose token carries that group.

> [!NOTE]
>
> The gateway keeps no user directory of its own. It authorizes each request from the user's IdP token, reading group membership from the token's `groups` claim and evaluating policies against it. There is no roster to enumerate and no accounts to pre-create, so the gateway has no SCIM endpoint.
>
> Manage users and groups in your IdP.
>
> Policy edits and group changes take different amounts of time to reach developers:
>
> * **Policy contents**: after you edit a policy and redeploy, the change reaches connected Claude Code clients on their next managed-settings poll, within an hour, apart from the [changes that apply only at the next launch](/docs/en/server-managed-settings#fetch-and-caching-behavior).
> * **Group membership**: changing a user's group changes which policy matches them at the next [silent refresh](#session), within `session.ttl_hours`. A running Claude Code session gets the new policy's permission rules on its next managed-settings poll, up to an hour after that refresh.
>
> Claude Desktop follows [its own schedule](#when-a-policy-change-reaches-claude-desktop).

#### Apply every matching policy

To apply every policy that matches a user, down to the first `match: {}` policy, set `policy_mode: layered` beside `policies`. Requires Claude Code v2.1.316 or later on every gateway replica.

This example has one group that loses `WebFetch` and one that gains Opus:

```yaml theme={null}
managed:
  policy_mode: layered
  policies:
    - match: { groups: [no-web] }
      cli:
        permissions: { deny: ["WebFetch"] }
    - match: { groups: [opus-users] }
      cli:
        availableModels: [opus, sonnet]
    - match: {}
      cli:
        availableModels: [sonnet]
        enforceAvailableModels: true
```

This table shows what a user in both `no-web` and `opus-users` receives under the default, `first_match`, and under `layered`:

| Setting | `first_match` | `layered` |
| - | - | - |
| `availableModels` | `sonnet` | `opus`, `sonnet` |
| `enforceAvailableModels` | `true` | `true` |
| `permissions.deny` | `WebFetch` | `WebFetch` |

If you set `policy_mode: layered`, the gateway merges each matching policy onto the ones below it in the `policies` list, by these rules:

* **Allow-lists, single values, and blocks such as `sandbox`**: each comes whole from the first-listed matching policy that sets it, so two groups' `availableModels` lists don't add up.
* **Deny-lists and hook arrays**: these add up across every matching policy, so a user in two groups gets both groups' deny rules.
* **`env`, `modelOverrides`, and `skillOverrides`**: entries merge by name, and the first-listed matching policy that sets a name supplies its value.
* **`managedMcpServers`**: from gateway v2.1.321, servers add up by name, so after you upgrade the gateway, users can get more servers and the credentials in those servers' `headers`. If you set it to `{}` in a policy's `cli` or `code` block, that block takes no servers from the policies below it.
* **`desktop` keys except `managedMcpServers`**: these merge by [the rules for the base `desktop` block](#how-a-role-policy-inherits-the-base-desktop-block).

> [!WARNING]
>
> Policies can add up to looser rules than any one of them gives alone. For example, the `match: {}` policy sets `sandbox.enabled: true`, one group's policy sets `permissions.allow: ["Bash"]`, and another group's sets `sandbox.enabled: false`. A user in both groups receives `Bash` allowed with the sandbox off. In this case, list the policy that allows `Bash` first, and copy the `match: {}` policy's whole `sandbox` block into it.
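
A minimal sketch of that fix, with hypothetical group names and assuming the catch-all's `sandbox` block holds only `enabled`:

```yaml theme={null}
managed:
  policy_mode: layered
  policies:
    # Listed first, so its sandbox block wins for users in both groups.
    - match: { groups: [bash-users] }        # hypothetical group
      cli:
        permissions: { allow: ["Bash"] }
        sandbox: { enabled: true }           # copy of the catch-all's whole block
    - match: { groups: [no-sandbox] }        # hypothetical group
      cli:
        sandbox: { enabled: false }
    - match: {}
      cli:
        sandbox: { enabled: true }           # assumed to be the whole block
```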

##### Settings that `policy_mode: layered` refuses

With `layered`, the gateway refuses to start on some settings, including these:

* **A `!` pattern**: a [`!` negation](/docs/en/permissions#special-characters-and-negation) in a `Read` or `Edit` rule in any policy's `permissions.deny` or `permissions.ask` list, the `match: {}` policy's included
* **A limit on hooks outside the catch-all**: `disableAllHooks`, `allowedHttpHookUrls`, or `httpHookAllowedEnvVars` in any policy other than `match: {}`
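
As a sketch of the hook rule, this fragment keeps the limit in the catch-all, where `layered` accepts it:

```yaml theme={null}
managed:
  policy_mode: layered
  policies:
    - match: { groups: [no-web] }
      cli:
        permissions: { deny: ["WebFetch"] }
        # Setting disableAllHooks here would stop the gateway at boot.
    - match: {}
      cli:
        disableAllHooks: true
```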

#### Start sessions on a model the policy allows

If `availableModels` excludes Claude Code's default model, requests can fail with a `400` until the developer picks a listed model, for example with `/model`.

To fix this, set [`enforceAvailableModels: true`](/docs/en/model-config#enforce-the-allowlist-for-the-default-model) in the same `cli` block, then check which kind of entry the list has:

* **An alias such as `sonnet`, or a built-in ID such as `claude-sonnet-4-6`**: sessions start on one of those models, and the Default option in `/model` resolves to it
* **`best`**: replace it with `opus`, because the gateway doesn't match `best` to a model
* **No alias or built-in ID in the list**: sessions can keep starting on the built-in default, so also set [`model`](/docs/en/model-config#control-the-model-users-run-on) to one of the listed IDs in that policy's `cli` block

This policy lists one custom ID that [`models`](#models) defines, and starts sessions on that ID:

```yaml theme={null}
managed:
  policies:
    - match: { groups: [restricted-projects] }
      cli:
        availableModels: [restricted-claude-opus-4-8]
        enforceAvailableModels: true
        model: restricted-claude-opus-4-8
        env:
          ANTHROPIC_DEFAULT_OPUS_MODEL: restricted-claude-opus-4-8   # opus and Default resolve to the ID too
```

#### Matcher values that stop the gateway at boot

At boot, the gateway checks the `match` block of every policy and the [`admin_groups`](#admin) list. Any of these values stops the gateway with an error that names the field:

* An empty `groups` list
* An empty entry in `groups` or in `admin_groups`
* An empty `email_domain`
* An `email_domain` that contains `@`, whitespace, or a comma. The gateway trims the value and strips one leading `@` before this check. Write one bare domain, such as `example.com`.

Before v2.1.232, the gateway started with these values. A policy with an empty `email_domain` and no `groups` list then matched every authenticated user, and an empty `admin_groups` entry could grant admin access.
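
As a sketch, this file covers two domains with one policy per domain, since a comma-separated value fails the check. The domains and model choices are placeholders:

```yaml theme={null}
managed:
  policies:
    # Rejected at boot: email_domain: "example.com, example.org" (comma, whitespace)
    # Rejected at boot: groups: [] (empty list)
    - match: { email_domain: example.com }   # placeholder domain
      cli:
        availableModels: [claude-opus-4-8]
        enforceAvailableModels: true
    - match: { email_domain: example.org }   # placeholder domain
      cli:
        availableModels: [claude-sonnet-4-6]
        enforceAvailableModels: true
```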

#### Choose `cli` or `code`

> [!WARNING]
>
> When a policy uses the `code` key, each of these stops the gateway from starting:
>
> * **Gateway version**: `code` requires Claude Code v2.1.296 or later on the gateway server. An earlier gateway refuses to start when it finds the key. Upgrade every replica before you add the key, and change `code` back to `cli` before you roll back to an earlier version.
> * **Mixed keys**: a file that has both `code` and `cli`, or its earlier spelling `settings`, stops the gateway at boot. Put every block under one key, in one edit.

A policy's Claude Code settings, such as a rule that denies reading `.env` files, go in a block under the `cli` or `code` key. `code` is the recommended key, and `cli` is the legacy key. Both keys take the same contents. The key decides where the settings are enforced:

* **`cli`**: the terminal, the VS Code and JetBrains extensions, and the Agent SDK. Under `cli`, Claude Desktop's Code tab gets the [derived settings](#claude-desktop-overlay), so a scoped rule such as `Read(./.env)` doesn't stop a user there.
* **`code`**: the same places, plus Claude Desktop's Code tab when the conditions in [Apply `code` settings in the Code tab](#apply-code-settings-in-the-code-tab) hold.

A file that uses `cli` still works. If the gateway finds `cli` in a policy with a [`desktop`](#claude-desktop-overlay) key, it warns at boot and starts anyway. Switch to `code` so that the settings can also cover the Code tab.

Before you switch, read [Apply `code` settings in the Code tab](#apply-code-settings-in-the-code-tab). The policy needs a `desktop` key and users' machines need setup before the settings apply there, and web search turns off in Claude Desktop.

This policy puts the deny rule under `code`, with an empty `desktop` key:

```yaml theme={null}
managed:
  policies:
    - match: {}
      code:
        permissions: { deny: ["Read(./.env)"] }
      desktop: {}
```

When you switch, delete any `serve_to_desktop` line in the same edit that renames the blocks. Where an instruction names the `cli` block, use your `code` block.

`serve_to_desktop: true` is a legacy way to offer a policy's `cli` settings to the Code tab. It has no effect when Claude Desktop connects through [`bootstrapUrl`](#claude-desktop-overlay). While your policies use `cli`, a boot warning that names this key means those settings aren't reaching the Code tab:

* **To cover the Code tab**: switch to `code`, once users' machines meet the conditions in [Apply `code` settings in the Code tab](#apply-code-settings-in-the-code-tab)
* **To stay on `cli`**: set `serve_to_desktop: false` beside `cli` in a policy to silence the warning
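
A minimal sketch of the second option, reusing the `.env` deny rule as a placeholder setting:

```yaml theme={null}
managed:
  policies:
    - match: {}
      cli:
        permissions: { deny: ["Read(./.env)"] }   # placeholder; not enforced in the Code tab
      serve_to_desktop: false                     # beside `cli`; silences the boot warning
      desktop: {}
```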

#### What goes in `cli`

Each `code` or `cli` value is a complete Claude Code `managed-settings.json` document, the same schema you would deploy via MDM or `/etc/claude-code/managed-settings.json`, expressed here as YAML. The CLI applies the delivered document at the managed tier, above user and project settings, in place of server-managed settings. It therefore ignores the settings [restricted to OS-level policy sources](/docs/en/server-managed-settings#current-limitations), such as `policyHelper` and `wslInheritsWindowsSettings`.

The gateway validates each document against the CLI's settings schema at boot, so an unrecognized top-level key fails boot with an error naming every offending key. Deliberately open parts of the schema still accept arbitrary values, because newer clients may recognize entries the gateway's schema doesn't. These open keys include `env`, `pluginConfigs`, and keys nested under `permissions`.

Because validation uses the schema bundled with the gateway's installed version, putting a top-level settings key introduced by a newer Claude Code release into managed config requires upgrading the gateway first. Smoke-test a new policy on one client before rolling it out.

The full key reference is in [Claude Code settings](/docs/en/settings-reference#all-settings). This example sets the keys most operators reach for first:

```yaml theme={null}
managed:
  policies:
    - match: {}
      cli:
        # Model access (also enforced server-side at /v1/messages)
        availableModels: [claude-opus-4-8, claude-sonnet-4-6, claude-haiku-4-5]
        enforceAvailableModels: true              # Default resolves inside the list

        # Permission policy
        permissions:
          deny:
            - "WebFetch"
            - "Read(./.env)"
            - "Read(./secrets/**)"
          disableBypassPermissionsMode: disable   # blocks --dangerously-skip-permissions
        allowManagedPermissionRulesOnly: true     # limit which user/project permission rules apply

        # Environment pushed into the CLI process. DISABLE_UPDATES blocks
        # background and manual updates; DISABLE_AUTOUPDATER stops
        # background updates.
        env:
          DISABLE_UPDATES: "1"                    # pin versions via your own distribution

        # Org-wide hooks. Hook commands run on developer machines, not the
        # gateway, so the path must exist on every client OS in the policy.
        hooks:
          PostToolUse:
            - matcher: "Edit|Write"
              hooks:
                - { type: command, command: /usr/local/bin/audit-edit.sh }
```

| Key | Enforced by | Effect |
| - | - | - |
| `availableModels` | Gateway + CLI | Model allowlist. Also checked at `/v1/messages`, so a patched client can't bypass it. |
| [`deniedModels`](/docs/en/settings-reference#deniedmodels), [`availableModelsMatch`](/docs/en/settings-reference#availablemodelsmatch) | Gateway + CLI | [Block specific models or versions](/docs/en/model-config#block-specific-models-or-versions) that `availableModels` would otherwise permit. A blocked model is rejected with a `400` at `/v1/messages` and is left out of `/v1/models`. The gateway's own check requires Claude Code v2.1.299 or later on the gateway server. The CLI's check requires v2.1.283 or later on clients, and earlier clients ignore both keys. |
| `permissions.allow` / `.deny` | CLI | Tool and command rules. See [Permissions](/docs/en/permissions) and [what a Bash rule doesn't match](/docs/en/permissions#bash-rule-limits). |
| `permissions.disableBypassPermissionsMode` | CLI | Set to `disable` to block [`bypassPermissions`](/docs/en/permission-modes#skip-all-checks-with-bypasspermissions-mode), the mode that skips permission prompts, and the `--dangerously-skip-permissions` flag. |
| `allowManagedPermissionRulesOnly` | CLI | Set to `true` to limit which [permission rules](/docs/en/settings-reference#allowmanagedpermissionrulesonly) from developers' settings apply. |
| `env` | CLI | Environment variables merged into the CLI process. Use for telemetry, auto-update, and model-name overrides. |
| `hooks` | CLI | Org-wide [hooks](/docs/en/hooks). |
| `managedMcpServers` | CLI | Remote MCP servers (`http` and `sse` only) [provided to every matching developer](/docs/en/managed-mcp#provide-servers-through-managed-settings) alongside the servers they add themselves. See [MCP servers in a policy](#mcp-servers-in-a-policy). Requires Claude Code v2.1.259 or later on the gateway server and on clients. Earlier clients ignore the key. |

Because these settings arrive over the network, the CLI shows each developer a security approval dialog before applying settings such as the following:

* `hooks`
* `env` variables that require the developer's approval, such as proxy and base-URL variables, and the `OTEL_EXPORTER_OTLP_ENDPOINT` value that the gateway's [telemetry](#telemetry) settings push
* shell-execution settings such as `apiKeyHelper` and `statusLine`
* the sandbox binary settings `sandbox.bwrapPath`, `sandbox.socatPath`, and `sandbox.ripgrep`
* sandbox settings that intercept traffic, inject credentials, or weaken isolation, such as `sandbox.network.tlsTerminate` and the proxy port settings. [Security approval dialogs](/docs/en/server-managed-settings#security-approval-dialogs) lists them all.

[Approval memory](/docs/en/server-managed-settings#approval-memory) covers how long an approval lasts and when the dialog appears again.

Claude Code applies some delivered `env` variables without showing the developer the approval dialog, such as model selection settings and numeric limits. Other delivered variables can require the developer's approval; a non-empty proxy, base-URL, or `OTEL_EXPORTER_OTLP_ENDPOINT` value always does. When a delivered variable needs approval, the dialog names it. [Environment variables and the approval dialog](/docs/en/server-managed-settings#environment-variables-and-the-approval-dialog) has the details, including four privacy toggles whose delivered value decides whether they need approval.

A [non-interactive run](/docs/en/server-managed-settings#security-approval-dialogs), such as `claude -p`, an Agent SDK session, or a session in Claude Desktop's Code tab, can't show the dialog. It applies the pushed settings for that run only and doesn't record them as approved, so the developer's next interactive session still shows the dialog.

If a developer declines, Claude Code exits that session rather than applying the policy. When you add a new hook, or any env var that triggers the dialog, to a broad policy, every matching developer sees the dialog in their interactive sessions. A running interactive session shows it on the next hourly poll; otherwise, it appears at the developer's next interactive startup.

The `cli` key was named `settings` in earlier releases, and the gateway still accepts that spelling as an alias. For new deployments, use [`code`](#choose-cli-or-code).

#### Test a policy before deployment

To check a config file and its policies in CI or before you deploy, use `--check config`, which requires Claude Code v2.1.334 or later:

```bash theme={null}
claude gateway --config gateway.yaml --check config
```

Before you run the check, set each `${VAR}` the file references and provide each `${file:/path}` file. The check runs without a database.
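
As a sketch, a CI step might look like this in GitHub Actions syntax. It assumes an earlier step checked out the repository and installed Claude Code, and that the file references a hypothetical `${OIDC_CLIENT_SECRET}` variable:

```yaml theme={null}
# Assumption: the repository is checked out and `claude` v2.1.334+ is on PATH.
- name: Check gateway config
  env:
    OIDC_CLIENT_SECRET: ${{ secrets.OIDC_CLIENT_SECRET }}   # hypothetical variable
  run: claude gateway --config gateway.yaml --check config
```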

#### Context window in terminal sessions

Terminal sessions signed in through `/login` use the 1M context window for Opus 4.7 and later, Sonnet 5 and later, Haiku 5.5, and the Fable models. By default, sessions compact near the [auto-compact window tuned for the model](/docs/en/model-config#compaction-near-400k-on-a-1m-model), which is 400K tokens on these models. To get these defaults on a machine that runs a version before v2.1.334, have the developer update Claude Code. Earlier versions behave differently:

* **Before v2.1.334**: sessions with the 1M window compacted at about 967K tokens
* **Before v2.1.287**: Claude Code treated the Opus and Fable models as having a 200K window unless the model ID ended in `[1m]`

To keep the full window in these sessions, put the [`modelSettings` entries for your organization](/docs/en/model-config#compaction-near-400k-on-a-1m-model) in the policy's `cli` block.

To have terminal sessions compact at the 200K boundary instead, set the [auto-compact window](/docs/en/model-config#set-the-auto-compact-window) in the policy's `env`:

```yaml theme={null}
managed:
  policies:
    - match: {}
      cli:
        env:
          CLAUDE_CODE_AUTO_COMPACT_WINDOW: "200000"
```

Claude Code applies this variable without showing the developer the approval dialog. The variable applies to every model, including model IDs that end in `[1m]`.

To turn off 1M context instead, set [`CLAUDE_CODE_DISABLE_1M_CONTEXT: "1"`](/docs/en/model-config#extended-context) in the same `env` block. Claude Code then treats every model as having a 200K window. In interactive sessions, each developer approves this variable in the [approval dialog](#what-goes-in-cli) before it takes effect.
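
A minimal sketch, assuming the setting should reach everyone through the `match: {}` policy:

```yaml theme={null}
managed:
  policies:
    - match: {}   # assumption: apply to every developer
      cli:
        env:
          CLAUDE_CODE_DISABLE_1M_CONTEXT: "1"   # needs approval in interactive sessions
```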

> [!NOTE]
>
> Claude Code doesn't read an alias's `upstream_model` to size its context window. If Claude Code doesn't recognize an alias in `models`, see [Correct the window for a gateway or custom model ID](/docs/en/model-config#correct-the-window-for-a-gateway-or-custom-model-id) to give the alias its underlying model's window.

#### One-hour prompt cache

To request the one-hour [prompt cache TTL](/docs/en/prompt-caching#cache-lifetime) instead of the default five minutes, add these keys to a policy's existing [`code`, `cli`, or `settings` block](#choose-cli-or-code) and restart the gateway. The keys need Claude Code v2.1.242 or later on the gateway server and on clients.

`promptCacheTtl` covers the main conversation. `subagentPromptCacheTtl` is optional and covers subagents, workflows, and background requests. This example adds both to a `match: {}` policy keyed `cli`:

```yaml theme={null}
managed:
  policies:
    - match: {}
      cli:
        promptCacheTtl: 1h
        subagentPromptCacheTtl: 1h
```

> [!WARNING]
>
> Set the keys only if your upstreams offer the one-hour TTL for every model the gateway serves. If an upstream rejects the TTL, the request fails, and neither the gateway nor Claude Code retries it with the five-minute TTL. For Amazon Bedrock, check [supported models, regions, and limits](https://docs.aws.amazon.com/bedrock/latest/userguide/prompt-caching.html#prompt-caching-models).

To confirm `promptCacheTtl`, sign in to the gateway as a user the policy matches and [check which TTL your cache writes used](/docs/en/prompt-caching#choose-the-ttl-yourself). Pass `--model` to repeat the check for each model the gateway serves.

One-hour cache writes [cost more](/docs/en/prompt-caching#cache-lifetime) than five-minute writes. For [spend limits](/docs/en/claude-apps-gateway-spend-limits#how-requests-are-priced) to count that higher rate, you need v2.1.286 or later on the gateway server.

#### MCP servers in a policy

To provide MCP servers to the Claude Code clients a policy matches, set [`managedMcpServers`](/docs/en/managed-mcp#provide-servers-through-managed-settings) in that policy's `cli` block. You need Claude Code v2.1.259 or later on the gateway server and on clients.

The gateway checks each entry at boot with [the same rules Claude Code applies on the client](/docs/en/managed-mcp#what-an-entry-can-contain), and if an entry fails a check, the gateway refuses to start and names the entry.

If you write a `${VAR}` reference in `gateway.yaml`, the gateway resolves it from its environment at boot through [secret expansion](#secret-expansion) before it runs the entry checks, so every matching client receives the literal value and can read it. The [header guidance for provided servers](/docs/en/managed-mcp#provide-servers-through-managed-settings) applies to the expanded value.
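
This sketch provides one remote server to a group. The group, server name, URL, header, and variable are hypothetical, and the `type` and `url` field names are assumptions to confirm against the entry rules linked above:

```yaml theme={null}
managed:
  policies:
    - match: { groups: [eng] }                 # hypothetical group
      cli:
        managedMcpServers:
          internal-docs:                       # hypothetical server name
            type: http                         # assumed field name; http or sse only
            url: https://mcp.example.com/docs  # assumed field name, placeholder URL
            headers:
              X-Team-Id: "${MCP_TEAM_ID}"      # hypothetical; clients get the literal value
```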

#### Claude Desktop overlay

If your organization also deploys [Claude Desktop](/docs/en/desktop), the same gateway serves both clients. Point `bootstrapUrl`, in Claude Desktop's [managed configuration](https://claude.com/docs/third-party/claude-desktop/configuration), at `<listen.public_url>/user/bootstrap`. Claude Desktop derives the OAuth issuer from that URL, runs the same device-code sign-in against this gateway, and fetches its configuration from the response.

> [!NOTE]
>
> Requires Claude Code v2.1.203 or later on the gateway server, and an explicit opt-in: `/user/bootstrap` returns 404 unless the policy matching the user carries a `desktop` key. An empty `desktop: {}` opts a policy in, and a `desktop` key on the `match: {}` base layer opts in every policy that inherits it. The audit log records each request as `desktop_bootstrap.serve` or `desktop_bootstrap.denied`.

##### Settings the gateway derives for Claude Desktop

The gateway derives much of the bootstrap response from the matched policy's `cli` or `code` block and from top-level gateway config:

* The model list, from `availableModels`. The list leaves out models that the policy blocks with [`deniedModels` or `availableModelsMatch: exact`](#what-goes-in-cli). This filter requires Claude Code v2.1.299 or later on the gateway server. [Extended context in Claude Desktop](#extended-context-in-claude-desktop) covers each model's 1M context option.
* Disabled tools, from bare tool-name `permissions.deny` entries. If you set `disabledBuiltinTools` in the policy's `desktop` block, the gateway serves the union of your value and the derived list, so you can disable more tools this way but can't re-enable one you disabled through `permissions.deny`.
* The egress allowlist, from `sandbox.network.allowedDomains`. If you set `coworkEgressAllowedHosts` in the policy's `desktop` block, the gateway uses that value instead of the derived list. If the allowlist the gateway serves includes `*` and the gateway doesn't also serve Claude Desktop's [`allowedWorkspaceFolders`](https://claude.com/docs/third-party/claude-desktop/code#applied-as-managed-policy), Claude Desktop doesn't turn on the [Bash sandbox](/docs/en/sandboxing) in the Code tab.
* An OTLP endpoint that points at the gateway itself, and the signed-in user's identity attributes. The gateway relays the exports it receives at that endpoint to your `forward_to` destinations. It includes the endpoint and the attributes when you set both [`telemetry.forward_to`](#telemetry) and `listen.public_url`.

  Claude Desktop exports every signal with one encoding: `http/protobuf`, or `http/json` when you set `OTEL_EXPORTER_OTLP_PROTOCOL` or one of its per-signal variants to `http/json` in the policy's `env`. Before Claude Code v2.1.261 on the gateway server, the response set `http/json` regardless, so a collector that accepts only protobuf rejected Claude Desktop's exports.

To set `disabledBuiltinTools`, `coworkEgressAllowedHosts`, or Claude Desktop's own `managedMcpServers` setting in a policy's `desktop` block, you need Claude Code v2.1.232 or later on the gateway server. Claude Desktop's `managedMcpServers` takes an array value rather than an object.

The gateway omits keys with no Claude Desktop equivalent, such as `hooks` and scoped permission rules like `Bash(npm *)`, from the bootstrap response.
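
This sketch marks which parts of a policy feed the bootstrap response. The domain is a placeholder, and it assumes `disabledBuiltinTools` takes the same tool names as `permissions.deny`:

```yaml theme={null}
managed:
  policies:
    - match: {}
      cli:
        availableModels: [claude-sonnet-4-6]   # source of the model list
        permissions:
          deny:
            - "WebFetch"                       # bare name: derived as a disabled tool
            - "Bash(npm *)"                    # scoped rule: omitted from the response
        sandbox:
          network:
            allowedDomains: [example.com]      # placeholder; source of the egress allowlist
      desktop:
        disabledBuiltinTools: [WebSearch]      # assumed tool name; added to the derived list
```

Under these assumptions, Claude Desktop should receive both `WebFetch` and `WebSearch` as disabled tools.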

##### Apply `code` settings in the Code tab

Apart from [some provider and model variables](/docs/en/desktop#managed-settings), the Claude Code settings a policy holds under its [`code`](#choose-cli-or-code) key apply in Claude Desktop's Code tab when all of these hold:

1. The policy also has a `desktop` key, and an empty `desktop: {}` counts
2. Claude Desktop is version 2.9939.2 or later
3. The Claude Code managed settings on the machine that runs the session [name this gateway](#client-side-managed-settings). Over SSH, that machine is the remote host.
4. That machine reaches the gateway over HTTPS on a private network

Deploy the [client-side managed settings](#client-side-managed-settings) to those machines before you rename `cli` to `code`. When the first two conditions hold and either of the last two fails, a user the policy matches gets one of these results:

* **Over HTTPS, where Claude Desktop bundles Claude Code v2.1.296 or later**: the Code tab doesn't start, and the reply to the user's prompt says why
* **Over HTTPS, where Claude Desktop bundles an earlier version**: the Code tab starts without your `code` settings, and nothing in the session says so
* **Over plain HTTP**: the Code tab starts without your `code` settings, whichever version Claude Desktop bundles

When a proxy in front of the gateway answers `/managed/settings` with its own 404, the Code tab also starts without your `code` settings, including on a machine that meets all four conditions.

In a policy that has a `desktop` key, a `code` block that holds settings turns off the WebSearch tool in Cowork, Chat, and the Code tab. For MCP servers, see [Where `managedMcpServers` applies](/docs/en/managed-mcp#where-managedmcpservers-applies).

##### Set Claude Desktop settings directly

Add the optional `desktop` block alongside `cli` or `code` to set Claude Desktop settings directly. Write settings from Claude Desktop's [managed configuration reference](https://claude.com/docs/third-party/claude-desktop/configuration) as flat key names. Leave out keys Claude Desktop reads only from MDM or local files, such as `bootstrapUrl`; the gateway rejects them at boot.

This example sets three Claude Desktop keys for the `eng-contractors` group alongside its `cli` settings:

```yaml theme={null}
managed:
  policies:
    - match: { groups: [eng-contractors] }
      cli:
        availableModels: [claude-sonnet-4-6]
        enforceAvailableModels: true
      desktop:
        isLocalDevMcpEnabled: false
        disableAutoUpdates: true
        banner: { enabled: true, text: "Contractor build: internal use only" }
```

##### What the gateway rejects at boot

The gateway fails at boot when a `desktop` block contains:

* A recognized key whose value Claude Desktop would reject or silently drop, such as an empty value.
* A key the gateway computes itself: the inference connection, the model list, and the OTLP relay. Configure those through [`upstreams`](#upstreams), [`models`](#models), and the [`telemetry`](#telemetry) section's `forward_to`.
* A legacy alias of a current key.
* From v2.1.300, any key whose name starts with `selfHosted`, such as the keys for a self-hosted session host. Remove these keys before you upgrade the gateway to v2.1.300 or later.

Before v2.1.232, the gateway accepted a fixed list of 11 feature-gate keys, such as `chatTabEnabled` and `disableAutoUpdates`, and rejected every other key at boot. Before v2.1.227, the gateway also rejected `chatTabEnabled` and `chatAdvancedFileAnalysisEnabled` at boot.

##### Keys the gateway doesn't know

On a gateway running Claude Code v2.1.295 or later, most keys from a newer Claude Desktop release need no gateway upgrade. On v2.1.321 or later, neither do most new sub-keys inside a known key.

Some keys and values still fail at boot, such as these:

* A new choice in a known key's fixed list of values.
* A likely typo of a key you can set in a `desktop` block, such as `disable_auto_updates` for `disableAutoUpdates`. The error suggests a name.

In each case, if the name or value is real in a newer Claude Desktop release, [upgrade the gateway](/docs/en/claude-apps-gateway-deploy#upgrades) to the latest release. Otherwise correct or remove it. To find out before you deploy, [test the policy](#test-a-policy-before-deployment).

##### Keys that need a later gateway or Claude Desktop version

These `desktop` keys and values need a minimum Claude Code version on the gateway server:

| Gateway server | Keys and values |
| - | - |
| v2.1.260 or later | `userPluginMarketplacesEnabled` and `userPluginUploadsEnabled` |
| v2.1.281 or later | `blockReadsOutsideWorkingDirectories`, `disableBypassPermissionsMode`, `configRecheckIntervalMinutes`, `sshClientPath`, the `required` value of `microsoftAuthBroker`, and the `continuousAccessEvaluation` field of a Microsoft 365 `managedMcpServers` entry |
| v2.1.293 or later | [`sshTransport`](https://claude.com/docs/third-party/claude-desktop/configuration#sshtransport) |

Claude Desktop's [managed configuration reference](https://claude.com/docs/third-party/claude-desktop/configuration) lists the release that first reads each key. Update Claude Desktop on members' machines before you rely on settings such as these:

* **`userPluginMarketplacesEnabled` and `userPluginUploadsEnabled`**: need Claude Desktop 1.37937.0 or later
* **`microsoftAuthBroker: required`**: releases that predate the `required` value read it as `disabled`, so set it only after every member's Claude Desktop supports it
* **`orgPluginSettings`**: releases before 1.15200.0 ignore the array form that the gateway serves and enforce no plugin tool policy

##### How a role policy inherits the base `desktop` block

The gateway fills in keys a policy's `desktop` block doesn't set from the `match: {}` catch-all's `desktop` block, the same way it fills in a policy's `cli` block from the base. If you set `disabledBuiltinTools` or `builtinToolPolicy` in both the base and a role policy, the gateway keeps the base's restriction:

* `disabledBuiltinTools`: the gateway uses the union of the base's list and the policy's list
* `builtinToolPolicy`: if you set a tool to a value other than `allow` in the base, the gateway keeps that value even if you set `allow` for the same tool in a role policy

For every other key, if you set it in the role policy, the gateway uses the role policy's value. The gateway replaces an array or a nested object such as `banner` whole, so if you set `banner.text` in a role policy, the gateway omits the base's `banner.backgroundColor` value. Under `policy_mode: layered`, the `managedMcpServers` key follows [its own merge rule](#apply-every-matching-policy).
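
This sketch shows a union and a whole replacement side by side. The tool names, banner text, and color format are assumptions:

```yaml theme={null}
managed:
  policies:
    - match: { groups: [eng-contractors] }
      desktop:
        disabledBuiltinTools: [WebFetch]   # assumed tool name; unioned with the base's list
        # Replaces the base banner whole, so repeat every field you want to keep.
        banner: { enabled: true, text: "Contractor build", backgroundColor: "#333333" }
    - match: {}
      desktop:
        disabledBuiltinTools: [WebSearch]  # assumed tool name
        disableAutoUpdates: true           # inherited, since the role policy doesn't set it
        # Assumption: backgroundColor takes a hex color string.
        banner: { enabled: true, text: "Internal use only", backgroundColor: "#333333" }
```

Members of `eng-contractors` should end up with both tools disabled, auto-updates off, and the contractor banner.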

##### When a policy change reaches Claude Desktop

After you redeploy the gateway with a changed policy, Claude Desktop applies most settings only when it next starts:

* **Closed**: Claude Desktop fetches the bootstrap response when it starts, so the change applies from the next start
* **Open**: Claude Desktop checks for a changed response every 10 minutes by default and applies a few settings without a restart. For the rest, such as [`skillCreationEnabled`](https://claude.com/docs/third-party/claude-desktop/configuration#skillcreationenabled), the user sees a **Relaunch Claude Desktop** card in the sidebar and keeps the previous configuration until they restart the app. After 24 hours by default, Claude Desktop shows a restart dialog and restarts on its own after 2 minutes of inactivity

To shorten the 24-hour wait, set [`relaunchEnforcementHours`](https://claude.com/docs/third-party/claude-desktop/configuration#relaunchenforcementhours) in the policy's `desktop` block. You need Claude Code v2.1.260 or later on the gateway server and Claude Desktop 1.40609.0 or later on members' machines. With `0`, the dialog appears as soon as Claude Desktop finds the change.
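
A minimal sketch, with four hours as an arbitrary illustrative value:

```yaml theme={null}
managed:
  policies:
    - match: {}
      desktop:
        relaunchEnforcementHours: 4   # illustrative value; the default wait is 24 hours
```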

#### Extended context in Claude Desktop

If you serve [Claude Desktop](#claude-desktop-overlay) from the gateway, its model picker offers a 1M context option for each listed model that can run with a 1M context window. These include Claude Opus 4.6 and later, Claude Sonnet 4.6 and later, and the Fable models. The option is the model's `[1m]` variant, which [Extended context](/docs/en/model-config#extended-context) describes. You need Claude Code v2.1.284 or later on the gateway server.

A [`models`](#models) entry gets no 1M option when:

* An upstream that can serve the entry maps it to a model without 1M support, including an upstream the gateway reaches only on failover
* Neither its `id` nor any of its `upstream_model` values names a Claude model, such as a custom alias routed to an application inference profile ARN

To change what the picker offers, use one of these:

* **Show only the 1M option**: set [`modelPrefer1mContext`](https://claude.com/docs/third-party/claude-desktop/configuration#modelprefer1mcontext) to `true` in the policy's `desktop` block. You need Claude Desktop 2.31226.0 or later on members' machines.
* **Offer the option by hand**: do this if your gateway server runs a version older than v2.1.284, or an entry names no Claude model. List the model twice in `models`, once with its plain ID and once with `[1m]` appended, both with the same `upstream_model` map. Claude Desktop shows the pair as one model with a 1M option. The gateway serves a `[1m]` entry without checking it, so add one only for a model your upstreams serve at 1M.

This example lists a custom alias and its `[1m]` variant, both routed to an application inference profile, and sets `modelPrefer1mContext`:

```yaml theme={null}
models:
  - id: corp-sonnet
    upstream_model:
      bedrock: arn:aws:bedrock:us-east-2:123456789012:application-inference-profile/sonnet-5-prod
  - id: corp-sonnet[1m]
    upstream_model:
      bedrock: arn:aws:bedrock:us-east-2:123456789012:application-inference-profile/sonnet-5-prod

managed:
  policies:
    - match: {}
      desktop:
        modelPrefer1mContext: true
```

##### Remove the 1M option

To remove the option from the picker, set `CLAUDE_CODE_DISABLE_1M_CONTEXT: "1"` in the `env` block under the policy's `cli` key. If you also listed an entry whose `id` ends in `[1m]`, the gateway still serves it, so delete that entry too.

The variable also reaches the terminal sessions of developers the policy matches. For what it changes there, see [Extended context](/docs/en/model-config#extended-context).
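
As a sketch, assuming you start from the `corp-sonnet` example above, removing the option takes two changes: delete the `[1m]` entry and set the variable. This version also drops `modelPrefer1mContext`, which it assumes you no longer need:

```yaml theme={null}
models:
  - id: corp-sonnet   # the corp-sonnet[1m] entry is deleted
    upstream_model:
      bedrock: arn:aws:bedrock:us-east-2:123456789012:application-inference-profile/sonnet-5-prod

managed:
  policies:
    - match: {}
      cli:
        env:
          CLAUDE_CODE_DISABLE_1M_CONTEXT: "1"
      desktop: {}   # assumption: modelPrefer1mContext is no longer needed
```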

#### Reject most programs other than Claude Code

To have the gateway reject most programs other than Claude Code, set `require_loaded_settings: true` beside `policies`. The gateway then returns `403` for model requests that lack the header Claude Code sends once it has loaded your managed settings. The setting requires at least one policy with Claude Code settings, and Claude Code v2.1.340 or later on every gateway replica.

A program that copies the header still gets through. The gateway checks only developers who match a policy with Claude Code settings. If you add a policy to check more developers, copy into it the deny rules, hooks, and other settings you need from developers' [MDM or `managed-settings.json` policy](/docs/en/managed-settings#where-each-mechanism-stores-the-policy). When the gateway delivers settings, Claude Code by default [ignores most keys in those sources](#precedence-with-other-managed-sources).

To avoid disrupting your developers' work, complete these steps in order before you turn the setting on:

1. Have developers update Claude Code to v2.1.340 or later.
2. Have developers update Claude Desktop to v18.57950.0 or later, and [serve its configuration from this gateway](#claude-desktop-overlay).
3. Add `CLAUDE_CODE_GATEWAY_HINT_HEADERS: "1"` to `env` in each policy with Claude Code settings. Then wait an hour so that open sessions load it. Developers on Claude Code before v2.1.340 see a prompt to approve this variable, and Claude Code exits if they decline.
4. Tell developers that `claude plugin eval` stops working.

#### Precedence with other managed sources

Claude Code sessions that use a [gateway sign-in](/docs/en/claude-apps-gateway#ci-pipelines-and-remote-machines), including non-interactive `claude -p` runs and Agent SDK sessions, receive the gateway's policies. If the gateway is unreachable at startup, signed-in sessions exit with an error.

If a device also has an MDM-delivered policy or a local `managed-settings.json`, gateway-delivered settings rank first. When the gateway delivers settings, Claude Code by default ignores most keys in those local sources.

Each of the other sources has its own rule:

* **MDM policy or `managed-settings.json`**: see [when the local sources apply](/docs/en/managed-settings#precedence-within-the-managed-tier) and the [keys Claude Code reads from every admin source](/docs/en/managed-settings#keys-read-from-every-admin-source), such as the sandbox lock keys, `forceRemoteSettingsRefresh`, and `env`
* **Embedding hosts such as [Claude Desktop](/docs/en/desktop)**: a host can supply policy through the SDK `managedSettings` option. See [when Claude Code applies it](/docs/en/managed-settings#parent-settings-from-embedding-hosts) and [how to restrict it with the `allowManaged*Only` locks](/docs/en/claude-apps-gateway#restrict-parent-settings).

### `telemetry`

The CLI sends metrics, logs, and, when enabled, traces to the gateway, which relays them verbatim to each configured destination. The exports use OpenTelemetry Protocol (OTLP) over HTTP. To skip the relay and have sessions export straight to your collector, [name the collector in a policy](#export-directly-to-your-collector). See [Monitoring usage](/docs/en/monitoring-usage) for the metrics and events the CLI emits.

#### Identity attributes in telemetry

In sessions signed in through `/login`, the CLI stamps each export with the authenticated user's identity, read from the gateway-issued JWT: the `user.id`, `user.email`, and `user.groups` attributes. Events that Claude Code logs before the developer signs in [don't carry this identity](/docs/en/monitoring-usage#standard-attributes).

[Claude Desktop](#claude-desktop-overlay) and Cowork sessions signed in through the gateway stamp their telemetry with `user.email` and `user.groups` alongside `enduser.id`, so you can cover terminal, Desktop, and Cowork usage with one query on `user.email` or `user.groups`. `user.groups` is the comma-separated IdP group list.

Desktop and Cowork telemetry also carries `enduser.sub`, the `sub` claim your identity provider issues for the user, which stays the same when a user's email changes. Terminal sessions stamp the same value under `user.id`, so a query that matches `enduser.sub` against terminal `user.id` covers one user's terminal, Desktop, and Cowork usage together. On Desktop and Cowork exports, `user.id` is an anonymous identifier, not the subject.

Like all OpenTelemetry data from Claude Code, these attributes go only to destinations your organization configures, never to Anthropic.

If a user's group list is longer than 255 characters once percent-encoded, or a group name contains a comma or equals sign, the gateway leaves `user.groups` off that user's Desktop and Cowork telemetry rather than truncating it. That user's terminal sessions still carry the full list.

The gateway leaves `enduser.sub` off when the subject is longer than 255 characters once percent-encoded, or contains a space, a character outside printable ASCII, or one of `,` `;` `=` `\` `"` `%`. That user's Desktop and Cowork telemetry keeps its other attributes.

To get these attributes on Desktop and Cowork telemetry, you need:

* **`user.email` and `user.groups`**: Claude Code v2.1.265 or later on the gateway server. `user.groups` also needs Claude Desktop 1.24012 or later on each developer's machine.
* **`enduser.sub`**: Claude Code v2.1.274 or later on the gateway server

#### Set telemetry destinations

To relay telemetry to your collectors, list each one under the `telemetry.forward_to` key.

This example sends metrics to two destinations:

```yaml theme={null}
telemetry:
  forward_to:
    - url: https://otel-collector.internal.example.com
      headers:
        Authorization: ${OTLP_TOKEN}
      # Per-signal opt-in. Default: metrics only.
      metrics: true
      logs: false
      traces: false
    - url: https://otlp.vendor.example.com   # no /v1/metrics: the gateway appends the signal path
      headers:
        api-key: ${VENDOR_API_KEY}
```

> [!WARNING]
>
> Each destination opts into `metrics`, `logs`, and `traces` independently, and the default is metrics only. The signals differ in sensitivity:
>
> * **Metrics**: aggregate counters such as token counts, cost, and session counts
> * **Logs and traces**: can carry full Bash commands, tool inputs, and file paths, covering anything Claude Code does on a developer's machine
>
> Enable logs and traces only on destinations with the access controls and retention policy that data warrants.

When no `forward_to` destination enables a signal, the gateway accepts that signal and discards it. If developers already export Claude Code telemetry to one of your collectors, add that collector as a `forward_to` destination so it keeps receiving their data after they sign in. Enable logs or traces on the destination if developers export those signals.

Both protobuf and JSON OTLP encodings are relayed, and any OpenTelemetry-compatible backend works as a destination.

Each `forward_to` URL must use `https://`, with one exception for a collector on the gateway's own loopback interface:

* `http://localhost:<port>` passes config validation, but the [SSRF guard](/docs/en/claude-apps-gateway-deploy#threat-model-summary) blocks every export with `ECONNREFUSED_SSRF` unless you set `CLAUDE_GATEWAY_ALLOW_LOOPBACK=1` in the gateway's environment
* `http://127.0.0.1:<port>` or `http://[::1]:<port>` fails boot unless that variable is set

For an in-cluster collector, expose it over HTTPS at its own internal address, or run it as a sidecar and set `CLAUDE_GATEWAY_ALLOW_LOOPBACK=1` in the gateway's environment.
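
A sidecar destination might look like this sketch, which assumes the collector accepts OTLP over HTTP on port `4318`:

```yaml theme={null}
telemetry:
  forward_to:
    # Assumption: the sidecar listens on 4318, the conventional OTLP/HTTP port.
    # Boot fails unless CLAUDE_GATEWAY_ALLOW_LOOPBACK=1 is set on the gateway.
    - url: http://127.0.0.1:4318
```

Using `127.0.0.1` instead of `localhost` surfaces a missing variable at boot rather than as a blocked export later.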

When `HTTPS_PROXY` is set, the gateway sends exports through that proxy.

To reach an internal collector directly, add it to `NO_PROXY` by hostname or by a domain with a leading dot such as `.internal.example.com`, which requires Claude Code v2.1.277 or later on the gateway server. Make sure the gateway can reach the collector without the proxy. An entry without a leading dot matches only that exact name, not names under it. CIDR ranges don't match.

With [proxy-only egress](#proxy-only-egress) turned on, allow the collector in the proxy instead, since any `NO_PROXY` entry keeps proxy-only egress off.
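
For a deployment without proxy-only egress, this sketch shows one way to set both variables. It assumes a Kubernetes container spec, and the proxy address is a placeholder:

```yaml theme={null}
# Assumption: the env list of the gateway's Kubernetes container spec.
env:
  - name: HTTPS_PROXY
    value: http://proxy.example.com:8080   # placeholder proxy address
  - name: NO_PROXY
    # The leading dot covers names such as otel-collector.internal.example.com.
    value: .internal.example.com
```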

#### Telemetry settings on developer machines

Telemetry is off in the CLI by default. When you set both `telemetry.forward_to` and `listen.public_url`, the gateway turns it on for connected clients by pushing six environment variables through `/managed/settings`:

* `CLAUDE_CODE_ENABLE_TELEMETRY=1`
* `OTEL_METRICS_EXPORTER`, `OTEL_LOGS_EXPORTER`, and `OTEL_TRACES_EXPORTER`, each set to `otlp` if at least one `forward_to` destination enables that signal and to `none` otherwise
* `OTEL_EXPORTER_OTLP_ENDPOINT=<public_url>`
* `OTEL_EXPORTER_OTLP_PROTOCOL=http/protobuf`

When you [add your own labels](#add-your-own-labels), the gateway also pushes `OTEL_RESOURCE_ATTRIBUTES`.

A gateway server running a Claude Code version before v2.1.265 pushes all three exporter selectors as `otlp`, including for signals no destination opted into.

Developers signed in through `/login` can't redirect exports with their own OTEL configuration:

* **Locally set variables**: Claude Code applies the pushed variables at the managed tier, so each one overrides the value a developer sets for it locally.
* **Locally configured endpoints**: with OTLP/HTTP export enabled, the CLI ignores any locally configured endpoint, whether or not the gateway pushed the telemetry variables. Its exports go to the gateway unless a policy [names your collector as the endpoint](#export-directly-to-your-collector).

[Traces](/docs/en/monitoring-usage#traces-beta) also require `CLAUDE_CODE_ENHANCED_TELEMETRY_BETA=1` on each client. Set it in a managed policy's `env` block, since the gateway doesn't push it. Developers approve it in the same [security approval dialog](#managed) that the pushed endpoint already triggers.

Set `CLAUDE_CODE_ENHANCED_TELEMETRY_BETA` to `1` only in the policies whose groups you want traced. A policy that doesn't set the variable inherits the value from your `match: {}` catch-all policy if that policy sets one, per the [merge rules](#managed). To keep a group's clients from sending traces even when a developer sets the variable locally, set it to `0` in that group's policy.
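
This sketch turns traces on for one group and forces them off for another. The `platform-eng` group name is hypothetical, and the example assumes `listen.public_url` is set and that your catch-all policy leaves the variable unset:

```yaml theme={null}
telemetry:
  forward_to:
    - url: https://otel-collector.internal.example.com
      metrics: true
      traces: true   # makes the gateway push OTEL_TRACES_EXPORTER=otlp

managed:
  policies:
    - match: { groups: [platform-eng] }   # hypothetical group name
      cli:
        env:
          CLAUDE_CODE_ENHANCED_TELEMETRY_BETA: "1"
    - match: { groups: [contractors] }
      cli:
        env:
          # Keeps traces off even if a developer sets the variable locally.
          CLAUDE_CODE_ENHANCED_TELEMETRY_BETA: "0"
```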

#### Send cumulative metrics

If your collector accepts only cumulative metrics, set [`OTEL_EXPORTER_OTLP_METRICS_TEMPORALITY_PREFERENCE`](/docs/en/monitoring-usage#common-configuration-variables) to `cumulative`. Claude Code sends delta metrics by default, and the gateway relays them without converting them. Set the variable where each kind of session reads it:

* **Terminal sessions**: in the `env` block under a policy's [`cli` or `code` key](#choose-cli-or-code)
* **Cowork sessions that [run on the user's machine](/docs/en/managed-settings#where-and-when-a-policy-applies)**: in the `env` block of the [client-side managed settings](#client-side-managed-settings) on that machine
* **Code tab sessions under a `code` policy**: in the policy's `env` block, once you meet the [conditions for `code` settings to apply](#apply-code-settings-in-the-code-tab)
* **Code tab sessions under a `cli` policy**: in the `env` block of the client-side managed settings on the machine that runs the session. Over SSH, that's the remote host.

If you add the variable to a machine's managed settings, also set [`parentSettingsBehavior: "merge"`](/docs/en/claude-apps-gateway#set-the-opt-in) in the highest-priority source on that machine. Otherwise, Code tab sessions under a `cli` policy lose the [egress allowlist](#claude-desktop-overlay), and they and Cowork sessions lose other policy that Claude Desktop passes as [parent settings](/docs/en/managed-settings#let-an-embedding-host-add-policy).
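
For terminal sessions, a minimal sketch of the policy change, assuming a catch-all policy that uses the `cli` key:

```yaml theme={null}
managed:
  policies:
    # Assumption: a catch-all cli policy. This covers terminal, IDE extension, and Agent SDK sessions.
    - match: {}
      cli:
        env:
          OTEL_EXPORTER_OTLP_METRICS_TEMPORALITY_PREFERENCE: cumulative
```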

#### Add your own labels

To put fixed labels such as `service.namespace` or `deployment.environment.name` on the telemetry of sessions signed in through the gateway, set `telemetry.resource_attributes`. Each label is an OpenTelemetry resource attribute, and every destination receives the same labels.

Sessions get the labels only when you also set `telemetry.forward_to` and `listen.public_url`. This example adds two labels:

```yaml theme={null}
telemetry:
  forward_to:
    - url: https://otel-collector.internal.example.com
  resource_attributes:
    service.namespace: claude
    deployment.environment.name: prod
```

The gateway refuses to start when a label breaks a rule, and the startup error names the label. The rules include:

* **Names**: don't use a reserved name in any letter case. The reserved names are everything that starts with `user.`, `enduser.`, or `identity.`, plus `service.name`, `service.version`, `claude.deployment_mode`, `host.arch`, `os.type`, `os.version`, and `wsl.version`.
* **Values**: use printable ASCII with no spaces and none of `, ; = \ " %`. Quote a value that is a number, `true`, or `false` so that YAML reads it as a string.

You need Claude Code v2.1.281 or later on every gateway replica to set `telemetry.resource_attributes`.

If you set `OTEL_RESOURCE_ATTRIBUTES` in a policy's `env` block, terminal sessions that policy matches get that value instead of the labels.
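
Because the policy value replaces the labels instead of adding to them, repeat any gateway-wide labels you still want. This sketch uses OpenTelemetry's comma-separated `key=value` format, and the `team` label is hypothetical:

```yaml theme={null}
managed:
  policies:
    - match: { groups: [contractors] }
      cli:
        env:
          # Repeats the two gateway-wide labels, then adds a hypothetical team label.
          OTEL_RESOURCE_ATTRIBUTES: "service.namespace=claude,deployment.environment.name=prod,team=contractors"
```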

Claude Code also copies each label onto every metric data point, so you can filter metrics by it in a backend that doesn't index resource attributes. To turn that copy off, see [Metrics cardinality control](/docs/en/monitoring-usage#metrics-cardinality-control).

#### Authenticate exports with Google Cloud credentials

To relay telemetry straight to Google Cloud, have the gateway authenticate its exports with Google Cloud credentials. Requires Claude Code v2.1.284 or later on the gateway server.

1. Make Application Default Credentials available on the gateway server, and give the account behind them [the roles that Google's Telemetry API needs](https://docs.cloud.google.com/stackdriver/docs/otlp/overview#auth), such as `roles/telemetry.writer`.
2. In a [`telemetry.forward_to`](#telemetry) destination, set the `auth` field to `{ google: {} }` and the `url` field to Google's OTLP endpoint, `https://telemetry.googleapis.com`.
3. Under [`telemetry.resource_attributes`](#add-your-own-labels), set `cloud.region`, `service.instance.id`, and `gcp.project_id` as labels. Google requires a location and an instance for metrics.
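
Steps 2 and 3 together might look like this sketch. All three label values are placeholders to replace with your own:

```yaml theme={null}
telemetry:
  forward_to:
    - url: https://telemetry.googleapis.com
      auth: { google: {} }   # uses Application Default Credentials on the gateway server
  resource_attributes:
    cloud.region: us-east5                # placeholder region
    service.instance.id: claude-gateway   # placeholder instance name
    gcp.project_id: example-prod          # placeholder project ID
```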

#### Group changes during an open session

Terminal sessions put `user.groups` on the OTLP resource and again on each metric data point and event. If a developer's groups change while a session is open, data points and events for usage after the next [silent refresh](#session) carry the new groups. The resource keeps the old groups until the developer restarts Claude Code, so group by the attribute on the data point or event.

If you turn on `resource_to_telemetry_conversion` in the OpenTelemetry Collector's Prometheus remote write exporter, the exporter replaces each data point's `user.groups` with the resource's, so every data point shows the old groups. To keep the data point's value, delete `user.groups` from the resource ahead of that exporter.

This OpenTelemetry Collector `resource` processor deletes the attribute in the pipelines that list it:

```yaml theme={null}
processors:
  resource/drop-user-groups:
    attributes:
      - key: user.groups
        action: delete
```

After you add `resource/drop-user-groups` to the metrics pipeline's `processors`, each series carries the `user_groups` label from its own data point.
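
A sketch of that pipeline in the collector's config, assuming you already define a receiver named `otlp`. The remote write URL is a placeholder, and the exporter's component name may differ in your collector version:

```yaml theme={null}
exporters:
  prometheusremotewrite:
    endpoint: https://prometheus.internal.example.com/api/v1/write   # placeholder URL
    resource_to_telemetry_conversion:
      enabled: true

service:
  pipelines:
    metrics:
      receivers: [otlp]   # assumption: defined elsewhere in your collector config
      # Runs before the exporter, so the resource no longer carries user.groups.
      processors: [resource/drop-user-groups]
      exporters: [prometheusremotewrite]
```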

#### Export directly to your collector

To have sessions signed in through `/login` send telemetry straight to your collector instead of through the relay, set `OTEL_EXPORTER_OTLP_ENDPOINT` to the collector's `https://` base URL in the `env` block of a [managed policy](#managed). Claude Code appends `/v1/metrics`, `/v1/logs`, or `/v1/traces` to the URL you set, such as `https://otel-collector.example.com:4318`, and exports each signal there over OTLP/HTTP. Requires Claude Code v2.1.265 or later on each developer's machine. Earlier clients export through the relay.

To authenticate to the collector, set `OTEL_EXPORTER_OTLP_HEADERS` in the same `env` block. Sessions never send the developer's gateway session token to a collector named this way.

When you add or change this endpoint in a policy, Claude Code asks each developer to approve it in the [security approval dialog](#managed) before applying it in an interactive session.

Claude Code checks the endpoint before it exports a signal directly, and keeps that signal on the relay when a check fails. The checks include:

* The endpoint comes from the gateway itself. If you set the same variable in an MDM profile or a local `managed-settings.json`, exports stay on the relay.
* The URL uses `https://`, or `http://` to a loopback address
* The URL resolves to a path ending in `/v1/<signal>`, with no query or fragment. Claude Code uses a per-signal variable such as `OTEL_EXPORTER_OTLP_METRICS_ENDPOINT` as written, so include the full path there.
* The URL isn't the gateway's own host. An endpoint addressed to the gateway keeps the relay path and its session token.
* [`otelHeadersHelper`](/docs/en/settings-reference#otelheadershelper) isn't set in any settings source, by you or the developer

The other variables you need in the same `env` block to turn export on depend on whether the gateway pushes them:

* **If the gateway [pushes the telemetry variables](#telemetry-settings-on-developer-machines)**: they cover enablement, selectors, and protocol. Set an `OTEL_*_EXPORTER` selector to `otlp` yourself only for a signal that no `forward_to` destination enables. Your endpoint overrides the pushed `<public_url>` value.
* **If the gateway doesn't push them**: set `CLAUDE_CODE_ENABLE_TELEMETRY=1`, the `OTEL_*_EXPORTER` selectors, and `OTEL_EXPORTER_OTLP_PROTOCOL=http/protobuf`.
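
For a gateway that doesn't push the variables, this sketch exports metrics only. `COLLECTOR_TOKEN` is a hypothetical variable, which the gateway resolves from its environment at boot:

```yaml theme={null}
managed:
  policies:
    - match: {}
      cli:
        env:
          CLAUDE_CODE_ENABLE_TELEMETRY: "1"
          OTEL_METRICS_EXPORTER: otlp
          OTEL_LOGS_EXPORTER: none
          OTEL_TRACES_EXPORTER: none
          OTEL_EXPORTER_OTLP_PROTOCOL: http/protobuf
          # Base URL only: Claude Code appends /v1/metrics.
          OTEL_EXPORTER_OTLP_ENDPOINT: https://otel-collector.example.com:4318
          # COLLECTOR_TOKEN is a hypothetical variable the gateway resolves at boot.
          OTEL_EXPORTER_OTLP_HEADERS: "Authorization=Bearer ${COLLECTOR_TOKEN}"
```

The header value is delivered to developer machines with the rest of the policy, so a credential that can only write telemetry is the safer choice.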

When the developer signs out, or signs in to a different gateway, exports to the collector stop and Claude Code drops each remaining batch rather than sending it.

#### When a destination fails

The gateway doesn't buffer, retry, or store telemetry, so it drops an export that doesn't reach a destination. The gateway logs a warning when a destination fails, and the exporting client receives a success response either way.

### HTTP tuning

Four optional top-level blocks, `access_control`, `limits`, `timeouts`, and `rate_limits`, tune the HTTP surface. The defaults suit most deployments.

| Block | Key | Default | Description |
| - | - | - | - |
| `access_control` | `allow_cidrs` / `deny_cidrs` | empty | Inbound IP allow and deny lists, matched against the client address after `trusted_proxies` resolution. `deny_cidrs` is checked first; a client it matches is rejected even if `allow_cidrs` also matches. If `allow_cidrs` is non-empty, the gateway is default-deny. `/healthz` and `/readyz` are exempt from `allow_cidrs`. When a trusted proxy sends an `X-Forwarded-For` entry that isn't an IP address, the real client is unknown, and the gateway logs a one-time warning that names what to check. If either list applies to the request, the gateway refuses the request with `403` and audit reason `xff_unparseable`. If neither applies, the gateway serves the request and uses the proxy's own address as the client IP for per-IP rate limits and audit. |
| `limits` | `max_request_bytes` | 32 MiB | Max inbound request body; oversize requests get `413` before the body is buffered. Raise for large file or image requests. |
| `limits` | `max_request_header_bytes` | unset | Lowers the gateway's 256 KiB limit on a request's total headers. A request over the limit returns `431`, and a value above 256 KiB has no effect. If developers get `431` after signing in, see [Request headers too large after sign-in](/docs/en/claude-apps-gateway-deploy#request-headers-too-large-after-sign-in). |
| `limits` | `max_url_length` | unset | When set, an over-long URL returns `414` |
| `timeouts` | `upstream_ttfb_ms` | 120000 | Max wait for the upstream's response headers (time to first byte). The response body then streams with no wall-clock cap. If the key is unset, the default applies to `provider: anthropic` upstreams, and on every other provider the gateway waits up to one hour for the response to start. To shorten that wait, see [Multiple upstreams](#multiple-upstreams). |
| `rate_limits` | `device_authorization.max` / `.window_seconds` | 30 / 600 | Per-IP rate limit on the unauthenticated device-authorization endpoint. Raise for a large org behind a shared egress IP or NAT. [Large rollouts](/docs/en/claude-apps-gateway-deploy#large-rollouts) shows how to size it. These limits apply only to the device-grant sign-in flow, not to `/v1/messages` inference. See [User-code brute-force resistance](/docs/en/claude-apps-gateway-deploy#user-code-brute-force-resistance). |
| `rate_limits` | `device_verify.max` / `.window_seconds` | 10 / 600 | Per-IP rate limit on `user_code` submissions at `/device`. It is what stops someone from guessing another developer's code. [Large rollouts](/docs/en/claude-apps-gateway-deploy#large-rollouts) shows how far to raise it. |
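
This sketch writes out the documented timeout and rate-limit defaults as a starting point for tuning:

```yaml theme={null}
# On gateway v2.1.295 or later, setting this key also shortens the one-hour
# wait for streaming requests on providers other than anthropic.
timeouts:
  upstream_ttfb_ms: 120000      # 2 minutes

rate_limits:
  device_authorization:
    max: 30
    window_seconds: 600
  device_verify:
    max: 10
    window_seconds: 600
```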

If you leave both `access_control` lists empty, which is the default, the gateway serves any client address, so only your network restricts who can reach it. That matters because a gateway can push [managed settings](#managed) that run commands on developer machines.

To refuse clients from outside your network, set `allow_cidrs` to these private ranges, plus any other internal ranges your developers connect from:

* **IPv4**: `10.0.0.0/8`, `172.16.0.0/12`, `192.168.0.0/16`, `100.64.0.0/10`, and `127.0.0.0/8`
* **IPv6**: `::1/128` and `fc00::/7`
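
A minimal sketch of that allow list, assuming your developers connect only from these ranges:

```yaml theme={null}
access_control:
  # Assumption: no other internal ranges are needed. Add yours to this list.
  allow_cidrs:
    - 10.0.0.0/8
    - 172.16.0.0/12
    - 192.168.0.0/16
    - 100.64.0.0/10
    - 127.0.0.0/8
    - "::1/128"
    - "fc00::/7"
```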

While `allow_cidrs` is empty, the gateway watches for requests from outside the private ranges above, without changing how it answers them:

* **Once per process**: when it serves such a request, the gateway logs a warning and emits an [`access.public_client` audit event](/docs/en/claude-apps-gateway-deploy#logs) carrying the client IP.
* **Not counted as public**: link-local addresses, `169.254.0.0/16` and `fe80::/10`.
* **Not checked**: health probes to `/healthz` and `/readyz`, which the gateway answers before this check runs.

The warning and the audit event both use the client address as the gateway resolves it. If a load balancer, port-forward, or tunnel relays traffic and isn't listed in `listen.trusted_proxies`, the gateway sees the relay's address, which is usually private. Neither the runtime warning nor a private allow list then catches traffic relayed through it.

If the relay [belongs in `listen.trusted_proxies`](#listen), list it there. Keep the gateway and everything in front of it unreachable from the public internet regardless.
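
For example, a sketch that trusts a load balancer's source range. The range is a placeholder:

```yaml theme={null}
listen:
  host: 0.0.0.0
  port: 8080
  public_url: https://claude-gateway.internal.example.com
  trusted_proxies:
    - 10.20.0.0/24   # placeholder: your load balancer's source range
```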

### `load_test_mode`

The `load_test_mode` block lets you load test a gateway without calling a model provider. While it's on, the gateway builds and signs each provider request as usual, discards it instead of sending it, and streams a canned reply back through its normal response path. The reply is filler text that begins with a sentence saying it is canned.

Requires Claude Code v2.1.282 or later on the gateway server. An earlier gateway refuses to start when it finds the key. Upgrade every replica before you add the block, and remove the block before you roll back.

The example below turns the mode on with the defaults, a reply of roughly 750 tokens of text streamed over about 10 seconds:

```yaml theme={null}
load_test_mode:
  enabled: true
  reply_tokens: 750     # roughly how many tokens of text each canned reply carries
  reply_seconds: 9.5    # how long a streamed reply takes
```

| Field | Required | Description |
| - | - | - |
| `enabled` | Yes | `true` turns the mode on. `false` turns it off and keeps your numbers in the file. The gateway refuses to start if the block is present without `enabled`. |
| `reply_tokens` | No | Default `750`. Roughly how many tokens of text each canned reply carries, a whole number from 1 to 100000. |
| `reply_seconds` | No | Default `9.5`. How long a streamed reply takes, from 0 to 600. `0` sends the whole reply at once. A reply to a non-streaming request always comes back at once. |

A load test in this mode covers the gateway, your Postgres, and everything in front of the gateway. It doesn't cover the provider's limits, speed, or network path, or the wait at each replica's [limit on concurrent upstream requests](/docs/en/claude-apps-gateway-deploy#concurrent-upstream-requests). A replica still logs the `client requests are open` warning when more requests are open than that limit allows, which is the point where production requests start to wait.

No model request is sent to the provider, so a replica's CPU per request is an estimate and reads lower than production, which also encrypts its traffic to the provider. Confirm a replica count with a small pilot against the real provider. Before v2.1.283, the estimate reads much lower.

While the mode is on, a request can carry an `x-load-test-user` header holding a whole number of up to seven digits. The gateway counts each number as a separate developer, with the email and groups of the developer whose token came with the request.

Give the load-test deployment its own empty database, because the gateway refuses to start with the mode on against a database in which any developer has already spent anything.
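
A sketch of the two blocks that might differ in the load-test deployment's copy of `gateway.yaml`. `LOADTEST_POSTGRES_URL` is a hypothetical variable name:

```yaml theme={null}
store:
  # Hypothetical variable that points at an empty database used only for load tests.
  postgres_url: ${LOADTEST_POSTGRES_URL}

load_test_mode:
  enabled: true   # reply_tokens and reply_seconds keep their defaults
```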

> [!WARNING]
>
> Never turn this on for a gateway that developers use. Every request gets the canned reply and no model is called. The gateway logs a `load_test_mode is on` warning at boot and marks each `inference` [audit event](/docs/en/claude-apps-gateway-deploy#logs) with `load_test: true` while the mode is on.

## Complete example

This example sets the core sections and leaves the [HTTP tuning blocks](#http-tuning) at their defaults. Copy it, delete what you don't need, and fill in your values.

```yaml gateway.yaml theme={null}
# Run with:
#   claude gateway --config gateway.yaml
#
# Operational log verbosity is controlled by the CLAUDE_GATEWAY_LOG_LEVEL
# environment variable (debug | info | warn | error; default info). debug
# also logs the claim names in each id_token, for groups_claim diagnosis.
# It does not affect audit events, which are always emitted.
# Set CLAUDE_GATEWAY_LOG_FORMAT=json to write operational log lines as JSON
# objects with severity, time, and message.

listen:
  host: 0.0.0.0
  port: 8080
  public_url: https://claude-gateway.internal.example.com
  # Omit the tls block when running behind a TLS-terminating ingress.
  # tls:
  #   cert: /certs/gateway.crt
  #   key: /certs/gateway.key
  # trusted_proxies:
  #   - <your-proxy-source-ranges>

oidc:
  issuer: https://example.okta.com
  client_id: 0oa1example2
  client_secret: ${OIDC_CLIENT_SECRET}
  allowed_email_domains:
    - example.com
  # Required when the issuer is the Okta org server, whose id_tokens
  # can omit email and groups; the gateway fills them from /userinfo.
  userinfo_fallback: true
  # allowed_groups: [claude-code-users]
  # Okta emits groups only when the `groups` scope is requested and the
  # app's groups claim filter allows them. The contractors policy below
  # matches on groups, so the scope is requested here.
  scopes: [openid, profile, email, offline_access, groups]
  # extra_auth_params: { access_type: offline, prompt: consent }  # Google
  # groups_claim: groups          # Entra app roles: use `roles`
  # email_claim: email

session:
  jwt_secret: ${GATEWAY_JWT_SECRET}   # openssl rand -base64 32
  # ttl_hours: 1

store:
  postgres_url: ${GATEWAY_POSTGRES_URL}
  # max_connections: 5
  # connect_timeout_seconds: 5
  # readiness_grace_seconds: 300   # keep passing the readiness check through a database failover

# Notice shown at sign-in. Anyone who can reach the gateway can read it.
# login_notice: This gateway is for Example Corp staff. For access questions, email it-help@example.com.

# Enables /v1/organizations/spend_limits (mirrors the Anthropic Admin API)
# and per-developer spend enforcement on /v1/messages. Omit to disable.
# Caps themselves are set via the admin API, not here.
# admin:
#   write_keys:
#     - { id: terraform, key: "${GATEWAY_ADMIN_WRITE_KEY_TF}" }
#   read_keys:
#     - { id: reporting, key: "${GATEWAY_ADMIN_READ_KEY}" }
#   admin_groups: [platform-finops]
#   blocked_message: request an increase at https://go.example.com/claude-limits
#   # audit_retention_days: 365
#   # spend_retention_months: 13
#   # identity_retention_days: 90
#   # group_limit_mode: min
#   # pooled_conflict_rule: priority_list
#   # pooled_priority_order: [eng-platform, eng-all]
#   # billing_group_tag: team

# enforcement:
#   fail_closed_on_error: false

# Load test this deployment without calling a model provider. Never on a
# gateway that developers use: every request gets a canned reply.
# load_test_mode:
#   enabled: true
#   # reply_tokens: 750
#   # reply_seconds: 9.5

# Meter at contracted rates instead of USD list price. Requires admin: or a
# managed: policy. With managed:, the same rates also go to signed-in clients.
# Rates below are placeholders, not real contract prices.
# pricing:
#   multiplier: 0.85
#   overrides:
#     - { upstream: anthropic, model: claude-sonnet-4-6, input: 3.30, output: 16.50, cache_read: 0.33, cache_write: 4.125 }

upstreams:
  - provider: anthropic
    auth:
      api_key: ${ANTHROPIC_API_KEY}

  # - provider: bedrock
  #   region: us-east-1
  #   auth: {}

  # - provider: mantle
  #   region: us-east-1
  #   models: [claude-opus-4-8, claude-opus-4-7, claude-haiku-4-5]
  #   auth: {}

  # - provider: anthropicAws
  #   region: us-east-1
  #   workspace_id: wrkspc_...
  #   auth:
  #     api_key: ${ANTHROPIC_AWS_API_KEY}

  # - provider: vertex
  #   region: us-east5
  #   project_id: example-prod
  #   auth: {}

  # - provider: foundry
  #   resource: example-foundry
  #   auth: { use_azure_ad: true }

auto_include_builtin_models: true
models:
  - id: claude-opus-4-8
    label: Claude Opus 4.8
    upstream_model:
      anthropic: claude-opus-4-8
      # bedrock: us.anthropic.claude-opus-4-8
      # mantle: anthropic.claude-opus-4-8
      # anthropicAws: claude-opus-4-8
      # vertex: claude-opus-4-8
      # foundry: <your-opus-deployment-name>
  - id: claude-sonnet-4-6
    label: Claude Sonnet 4.6
    upstream_model:
      anthropic: claude-sonnet-4-6
  - id: claude-haiku-4-5
    label: Claude Haiku 4.5
    upstream_model:
      anthropic: claude-haiku-4-5

managed:
  policies:
    - match: { groups: [contractors] }
      cli:
        availableModels: [claude-haiku-4-5]
        # allow auto-approves these tools; it does not block the rest.
        # Add deny rules to restrict tools.
        permissions: { allow: [Read, Grep] }
    - match: {}
      cli:
        availableModels: [claude-opus-4-8, claude-sonnet-4-6, claude-haiku-4-5]
        # Constrain the Default picker option to each policy's availableModels
        # instead of the built-in default, so no role gets a 400 on Default.
        # The contractors policy inherits this key.
        enforceAvailableModels: true
        permissions:
          allow: [Read, Grep, Edit]
          deny: ["WebFetch"]
        env: { HTTP_PROXY: "http://proxy.example.com:8080" }

telemetry:
  forward_to:
    - url: https://otel.internal.example.com:4318
      headers:
        Authorization: Bearer ${OTEL_TOKEN}
```

## Client-side managed settings

Point each developer machine at the gateway through Claude Code's [managed settings](/docs/en/managed-settings). The gateway can't push the login keys itself, because they're what tell the client where the gateway is.

For the CLI, deploy a `managed-settings.json` file to each device, typically via your MDM platform. For the file path, see [where each mechanism stores the policy](/docs/en/managed-settings#where-each-mechanism-stores-the-policy).

In this example file, the two login keys, `forceLoginMethod` and `forceLoginGatewayUrl`, route each developer's `/login` to your gateway:

```json theme={null}
{
  "forceLoginMethod": "gateway",
  "forceLoginGatewayUrl": "https://claude-gateway.internal.example.com",
  "parentSettingsBehavior": "merge"
}
```

`parentSettingsBehavior: "merge"` lets Claude Desktop keep delivering the egress allowlist to its embedded Claude Code sessions. [Deliver policy to Claude Desktop sessions](/docs/en/claude-apps-gateway#deliver-policy-to-claude-desktop-sessions) explains the mechanism and where the opt-in must sit.

To refuse Claude Code sessions that aren't on the gateway that `forceLoginGatewayUrl` names, add [`"allowedProviders": ["gateway"]`](/docs/en/settings-reference#allowedproviders) beside the login keys. Requires Claude Code v2.1.285 or later. Leave the `allowedProviders` key off the gateway host, because `claude gateway` refuses to run when the key is set there.

> [!NOTE]
>
> If you deliver settings through Group Policy on Windows or a configuration profile on macOS, Claude Code ignores [most keys](/docs/en/managed-settings#how-claude-code-combines-managed-sources) in the `managed-settings.json` file by default. Put all of the file's keys in that policy or profile too. Keep deploying the file: on Windows, Claude Code can use it when it can't read the registry.

### Connect Claude Desktop to a Claude apps gateway

For Claude Desktop, set the `bootstrapUrl` key in Claude Desktop's own [managed configuration](https://claude.com/docs/third-party/claude-desktop/configuration) to `<listen.public_url>/user/bootstrap`. On the gateway, opt users in with a `desktop` key in their policy, as [Claude Desktop overlay](#claude-desktop-overlay) describes.

If you set the `allowedProviders` key in `managed-settings.json`, Claude Desktop's Cowork and Code tab sessions must also match the list:

* **Claude Desktop signed in through your gateway**: for users whose gateway policy delivers settings under the [`code`](#choose-cli-or-code) key, Cowork and Code tab sessions already count as `"gateway"`. For other users, also add [`"customEndpoint"`](/docs/en/settings-reference#allowedproviders) and pin the gateway's URL as `ANTHROPIC_BASE_URL` in the `env` block of `managed-settings.json`.
* **Claude Desktop signed in to claude.ai**: to keep Cowork working, add [`"anthropic"`](/docs/en/settings-reference#allowedproviders) to the list, which also allows Claude Code sessions that connect directly to Anthropic.

### Set gateway sign-in keys in a managed source

Claude Code honors [`forceLoginGatewayUrl`](/docs/en/settings-reference#forcelogingatewayurl), [`gatewayInternalNetworks`](/docs/en/settings-reference#gatewayinternalnetworks), and the `"gateway"` value of [`forceLoginMethod`](/docs/en/settings-reference#forceloginmethod) from a managed source on the machine: `managed-settings.json`, the macOS plist or Windows HKLM registry, or a policy helper. For a developer's own `~/.claude/settings.json`, see [Set the gateway URL in user settings](/docs/en/claude-apps-gateway#set-the-gateway-url-in-user-settings).

Leave `forceLoginMethod` and `forceLoginOrgUUID` out of the settings your [gateway policies](#managed) deliver. If you include either key, Claude Code [can exit at startup](/docs/en/errors#administrator-policy-requires-a-cloud-gateway-sign-in) on machines that have an API key, auth token, or `apiKeyHelper`, even after developers sign in.

## Related

* [Claude apps gateway overview](/docs/en/claude-apps-gateway): quickstart and developer connection
* [Deployment guide](/docs/en/claude-apps-gateway-deploy): IdP setup, container image, Kubernetes and Cloud Run, and operations
* [Spend limits](/docs/en/claude-apps-gateway-spend-limits): per-developer caps and the Admin API