# Claude apps gateway deployment and operations
Source: https://code.claude.com/docs/en/claude-apps-gateway-deploy

Register the gateway with your IdP, build the container, deploy on Kubernetes or Cloud Run, and operate it: health checks, secret rotation, upgrades, and security.

> [!NOTE]
>
> **Plan your gateway's network first.** At sign-in, Claude Code refuses a Claude apps gateway whose hostname resolves to a public IP address, even one the internet can't reach.
>
> A Claude apps gateway can push settings to users' machines, including hooks that run shell commands. The check helps keep users from accidentally signing in to a malicious gateway on the public internet. Keep your own gateway off the internet too.
>
> Choose the gateway's address before you choose where it runs. Usually that's a private address that users reach on your internal network or over a VPN. If your internal network uses public IPv4 ranges, you can list one range that holds both the gateway and your users' machines. Claude Code takes that match as a sign that the gateway is on your internal network. See [Choose an address for the gateway](#choose-an-address-for-the-gateway). If neither fits your network, contact your Anthropic account team.

This page covers the operational side of running [Claude apps gateway](/docs/en/claude-apps-gateway): registering an OAuth client in your identity provider (IdP), deploying the gateway as a container, and running it day-to-day. For every option in the `gateway.yaml` file the gateway reads at boot, see the [Configuration reference](/docs/en/claude-apps-gateway-config).

## Identity provider setup

Register a confidential OAuth/OpenID Connect (OIDC) web application with a single redirect URI, `https://<gateway>/oauth/callback`, and assign it to the users or groups who should have gateway access. The gateway authenticates to the IdP with the registration's client secret, or with a certificate you upload to the registration if your IdP uses [certificate credentials](/docs/en/claude-apps-gateway-config#certificate-client-authentication) instead.

Any OIDC-compliant IdP works: Okta, Microsoft Entra ID, Google Workspace, Keycloak, Dex, PingFederate, and others. The IdP must meet three requirements:

* Serves `/.well-known/openid-configuration`, over HTTPS in production. A loopback [issuer](/docs/en/claude-apps-gateway-config#oidc) requires `CLAUDE_GATEWAY_ALLOW_LOOPBACK=1`.
* Supports the authorization-code flow. If your IdP rejects Proof Key for Code Exchange (PKCE), set `oidc.use_pkce: false`.
* Returns `email` and optionally `groups` in the id_token, or serves them from the userinfo endpoint with `oidc.userinfo_fallback: true`.

For private PKI, set `oidc.ca_cert_pem`.
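
One way to sanity-check an IdP against these requirements is to read its discovery document before you register the gateway. This is a minimal sketch: `check_discovery`, `report`, and the `ISSUER` variable are hypothetical names, and the fields it looks for are standard OIDC and OAuth metadata rather than anything the gateway defines.

```bash theme={null}
# Hypothetical helper: reads an OIDC discovery document on stdin and
# reports which capabilities it advertises.
check_discovery() {
  doc=$(tr -d ' \t\r\n')  # drop whitespace so each field can be matched on one line
  report() {
    if printf '%s' "$doc" | grep -Eq "$2"; then echo "$1: yes"; else echo "$1: no"; fi
  }
  report "authorization-code flow" '"response_types_supported":\[[^]]*"code"'
  report "PKCE S256 advertised" '"code_challenge_methods_supported":\[[^]]*"S256"'
  report "userinfo endpoint" '"userinfo_endpoint":"https://'
}

# Assumption: ISSUER holds the value you plan to use for oidc.issuer.
if [ -n "${ISSUER:-}" ]; then
  curl -fsS "${ISSUER%/}/.well-known/openid-configuration" | check_discovery
fi
```

A `no` for PKCE is only a hint, because an IdP can accept PKCE without advertising it. The document also can't tell you which claims end up in the id_token.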

### Configure Okta

If `oidc.issuer` is the Okta org authorization server, such as `https://example.okta.com`, make these changes to get email and group claims:

* Set `oidc.userinfo_fallback: true`, because the id_token can omit `email` and `groups`
* For groups, set `oidc.scopes: [openid, profile, email, offline_access, groups]` and allow your groups in the app's groups claim filter

With a custom authorization server, such as `https://example.okta.com/oauth2/default`, configure it to return `email` and optionally `groups` in the id_token.
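
For the org authorization server, the keys above might combine as in this sketch. The file name `oidc-okta.yaml` is hypothetical, and the fragment leaves out the client credentials, so merge it into the `oidc` block of your `gateway.yaml` rather than using it alone.

```bash theme={null}
# Hypothetical fragment file; client credentials are intentionally omitted.
cat > oidc-okta.yaml <<'EOF'
oidc:
  issuer: https://example.okta.com
  # The org server's id_token can omit email and groups.
  userinfo_fallback: true
  scopes: [openid, profile, email, offline_access, groups]
EOF
```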

### Configure Microsoft Entra ID

To sign developers in with Microsoft Entra ID, set `oidc.issuer` to `https://login.microsoftonline.com/<tenant-id>/v2.0`. To match developers by group, have Entra send groups or App Roles:

* **Groups**: [add a groups claim](https://learn.microsoft.com/en-us/entra/identity-platform/optional-claims#configure-groups-optional-claims) to the app registration. If Entra emits group Object IDs, as it does by default, use those IDs in `managed.policies.match.groups`.
* **App Roles**: for human-readable names, [define and assign App Roles](https://learn.microsoft.com/en-us/entra/identity-platform/howto-add-app-roles-in-apps) and set `oidc.groups_claim: roles`
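
As a sketch of the App Roles option, this writes the two keys for a given tenant. The `TENANT_ID` variable, its all-zero default, and the file name `oidc-entra.yaml` are placeholders, and the client credentials are left out.

```bash theme={null}
# Placeholder tenant ID; replace it with your own.
TENANT_ID="${TENANT_ID:-00000000-0000-0000-0000-000000000000}"

# Unquoted heredoc so the shell expands TENANT_ID into the hypothetical file.
cat > oidc-entra.yaml <<EOF
oidc:
  issuer: https://login.microsoftonline.com/${TENANT_ID}/v2.0
  # Match policies on App Role names instead of group Object IDs.
  groups_claim: roles
EOF
```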

### Configure Google Workspace

To sign developers in with Google Workspace, set `oidc.issuer` to `https://accounts.google.com`. To get groups and refresh tokens from Google, set these keys:

* **Groups**: Google's id_token doesn't carry groups, so configure [`oidc.google_groups`](/docs/en/claude-apps-gateway-config#oidc) to use group-based `allowed_groups` or `managed.policies`. Without it, use `oidc.allowed_email_domains` for membership gating and `managed.policies.match.email_domain` for policy assignment.
* **Refresh tokens**: Google ignores the `offline_access` scope, so set `oidc.scopes: [openid, profile, email]` and `oidc.extra_auth_params: { access_type: offline, prompt: consent }`
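
A minimal sketch of the setup without `oidc.google_groups`, gating membership by email domain. The domain `example.com` and the file name `oidc-google.yaml` are placeholders, the list form of `allowed_email_domains` is an assumption, and the client credentials are left out.

```bash theme={null}
# Hypothetical fragment file; client credentials are intentionally omitted.
cat > oidc-google.yaml <<'EOF'
oidc:
  issuer: https://accounts.google.com
  # Google ignores offline_access, so request refresh tokens through auth params.
  scopes: [openid, profile, email]
  extra_auth_params: { access_type: offline, prompt: consent }
  # Assumption: list syntax. example.com is a placeholder domain.
  allowed_email_domains: [example.com]
EOF
```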

### Renew sessions with refresh tokens

Refresh tokens let the gateway renew a developer's session silently. When the IdP disables a user and refuses the next refresh, the session ends within [`ttl_hours`](/docs/en/claude-apps-gateway-config#session).

The gateway requests `offline_access` by default to get a refresh token. If your IdP requires explicit consent for offline access, configure the OAuth client to allow it.

> [!WARNING]
>
> If your IdP can't issue refresh tokens, developers re-run the browser login when their session expires. To keep that from happening every hour, raise [`session.ttl_hours`](/docs/en/claude-apps-gateway-config#session) to `8` or `12`. A disabled user then keeps access until the longer TTL elapses.

## Deployment

The gateway is a single stateless Linux binary that coordinates through Postgres, so deploy it the way you deploy any other stateless service in your environment. Keep it inside your network, where your developers can reach it over HTTPS and it can reach your IdP, and treat it like any service holding a production credential.

A few decisions shape the deployment beyond where it runs:

* **Cost**: no separate license or per-seat fee. The gateway is part of the `claude` binary, so you pay for inference through your existing commitment, plus the compute it runs on.
* **Bypass**: the gateway doesn't enforce that the only route to a model goes through it. A developer with their own credential can still call the provider directly, so closing that path is a network policy decision, for example blocking egress to `api.anthropic.com` except from the gateway. Blocking that egress also breaks the [WebFetch domain safety check](/docs/en/data-usage#webfetch-domain-safety-check), which calls `api.anthropic.com` from each developer's machine. Set `skipWebFetchPreflight: true` in the managed policy to disable it.
* **Multiple gateways**: each is a separate deployment with its own config. A developer who switches gateways signs in again, since Claude Code keeps one gateway sign-in per `CLAUDE_CONFIG_DIR` directory. To serve multiple OIDC issuers, run separate instances.
* **Serverless**: Cloud Run works if you set `min-instances: 1` to avoid cold OIDC discovery. Lambda and Cloud Functions don't work, because the gateway is a long-running HTTP server.

### Configure your load balancer or ingress

If you put a load balancer or ingress in front of the gateway, check these settings:

* **Client addresses**: if the load balancer appends each client's address to `X-Forwarded-For`, list its source ranges in [`listen.trusted_proxies`](/docs/en/claude-apps-gateway-config#listen). Until you do, developers share one per-IP [sign-in limit](#large-rollouts), and the gateway uses the load balancer's IP for your [`access_control`](/docs/en/claude-apps-gateway-config#http-tuning) lists and audit events. The [Google Cloud](/docs/en/claude-apps-gateway-on-gcp) and [AWS](/docs/en/claude-apps-gateway-on-aws) examples show values.
* **Redirects**: don't redirect requests bound for the gateway's device-authorization and token endpoints, for example with an HTTP-to-HTTPS or host-canonicalization rewrite at the ingress. Claude Code doesn't follow redirects on those requests, so an ingress rule that redirects them breaks sign-in and token refresh.
* **Idle timeout**: set the load balancer's idle timeout longer than the gateway's keepalive interval. A default such as the ALB's 60 seconds is enough to keep a quiet stream open.

On every upstream except `provider: anthropic`, the gateway writes an SSE `ping` once a stream has been silent for about 15 seconds. Gateways older than v2.1.229 send nothing during quiet periods on those upstreams, so update them or [raise the timeout](/docs/en/claude-apps-gateway-on-aws#troubleshooting). On `provider: anthropic`, the gateway passes through the Anthropic API's own pings.
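
For the client-address setting, a `listen` block behind a load balancer might look like this sketch. The hostname, the `10.0.0.0/24` range, and the file name `listen.yaml` are placeholders, and writing the ranges as a list of CIDRs is an assumption to check against the configuration reference.

```bash theme={null}
# Hypothetical fragment file with placeholder values.
cat > listen.yaml <<'EOF'
listen:
  port: 8080
  public_url: https://gateway.internal.example.com
  # Assumption: CIDR list. Use your load balancer's source ranges only.
  trusted_proxies:
    - 10.0.0.0/24
EOF
```

Keeping the range to the load balancer's own subnet limits which peers the gateway trusts to report a client address.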

### Choose an address for the gateway

Claude Code accepts a gateway's address in one of two ways:

* **Private address**: put the gateway behind an internal load balancer or VPN, with a hostname that resolves only to private addresses, such as RFC 1918 or CGNAT `100.64.0.0/10`. Users' machines can be on any address. The [private-network prerequisite](/docs/en/claude-apps-gateway#prerequisites) lists the accepted ranges.
* **Declared block**: if your internal network uses public IPv4 space your organization owns, list the block in the `gatewayInternalNetworks` managed setting. The gateway and the user's machine must both be in that block. See [Allow a gateway on public address space you own](/docs/en/claude-apps-gateway#allow-a-gateway-on-public-address-space-you-own).

If no single block contains both, give the gateway a private address instead.
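
Before you publish a hostname, you can roughly check that it resolves only to private space from a user's network. This sketch is not Claude Code's own check: it covers only RFC 1918 and CGNAT IPv4 ranges and ignores IPv6. `is_private_ipv4` and `GATEWAY_HOST` are hypothetical names, and `getent` assumes a Linux machine.

```bash theme={null}
# Hypothetical helper: succeeds for RFC 1918 and CGNAT (100.64.0.0/10) addresses.
is_private_ipv4() {
  case "$1" in
    10.*|192.168.*) return 0 ;;
    172.1[6-9].*|172.2[0-9].*|172.3[01].*) return 0 ;;  # 172.16.0.0/12
    100.6[4-9].*|100.[7-9][0-9].*|100.1[01][0-9].*|100.12[0-7].*) return 0 ;;
    *) return 1 ;;
  esac
}

# Assumption: GATEWAY_HOST is the hostname users will sign in to.
if [ -n "${GATEWAY_HOST:-}" ]; then
  getent ahostsv4 "$GATEWAY_HOST" | awk '{ print $1 }' | sort -u | while read -r ip; do
    if is_private_ipv4 "$ip"; then echo "$ip private"; else echo "$ip NOT private"; fi
  done
fi
```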

### Container image

Build your own image around the native `claude` binary from the standard Claude Code release:

1. Download the Linux build for your image architecture from a pinned release: `https://downloads.claude.ai/claude-code-releases/<version>/<build>/claude`. `<version>` is a release number from the [changelog](/docs/en/changelog), such as `2.1.309`. `<build>` is `linux-x64` or `linux-arm64`, with `-musl` appended for a musl-based image.
2. Verify it against the release's GPG-signed `manifest.json` as described in [Binary integrity and code signing](/docs/en/setup#binary-integrity-and-code-signing).
3. Run `chmod +x claude`, then copy the binary into the build context.

Mirror the release into your internal registry if your builds can't reach the release host, and pin the version your fleet runs.
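
The download step can be scripted so the version stays pinned in one place. In this sketch, `release_url`, `fetch_claude`, and the `build/` directory are hypothetical names, and signature verification is left to the linked procedure.

```bash theme={null}
# Hypothetical helper: builds the release URL from a version and a build name.
release_url() {
  printf 'https://downloads.claude.ai/claude-code-releases/%s/%s/claude\n' "$1" "$2"
}

# Hypothetical helper: downloads the binary to ./claude and fails on HTTP errors.
fetch_claude() {
  curl -fL -o claude "$(release_url "$1" "$2")"
}

# Usage, with build/ as an assumed build context:
#   fetch_claude 2.1.309 linux-x64
#   (verify ./claude against the signed manifest.json here)
#   chmod +x claude && cp claude build/
```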

Beyond the binary, the image needs:

* **A C library**: glibc, or musl for a `-musl` build. The binary has no other dynamic dependencies.
* **A writable state directory**: the gateway runs as any user, but minimal images have no writable home. Set `CLAUDE_CONFIG_DIR` to a writable path such as `/tmp/.claude`.
* **The container command**: `claude gateway --config /etc/claude/gateway.yaml`, with the config file mounted read-only and secrets supplied as environment variables. The gateway listens on `listen.port`, default `8080`.
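
These requirements might translate to a Dockerfile like the one this sketch writes. The `debian:bookworm-slim` base image, the install path, and the numeric user are assumptions; any glibc image should serve for a non-musl build.

```bash theme={null}
# Writes a minimal Dockerfile next to the verified claude binary.
cat > Dockerfile <<'EOF'
# Assumption: a glibc base image, paired with a non-musl build.
FROM debian:bookworm-slim
COPY claude /usr/local/bin/claude
# Writable state directory, since the user below has no home.
ENV CLAUDE_CONFIG_DIR=/tmp/.claude
# Assumption: an arbitrary non-root UID.
USER 65532
EXPOSE 8080
CMD ["claude", "gateway", "--config", "/etc/claude/gateway.yaml"]
EOF
```

The config file and secrets stay out of the image, so you can mount and inject them at run time.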

### Kubernetes

Run the gateway as a Deployment, like any stateless service:

* Mount the config from a ConfigMap and secrets from a Secret; reference secrets in the YAML via `${file:/path/to/secret}` or as environment variables
* Terminate TLS at the Ingress and set `listen.public_url` to the Ingress hostname
* Point the readiness probe at `GET /readyz` and the liveness probe at `GET /healthz`
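
A minimal Deployment covering the config mount, secrets, and probes could look like this sketch. The image reference, the replica count, and the names `claude-gateway`, `gateway-config`, and `gateway-secrets` are hypothetical, and the Service and Ingress are left out.

```bash theme={null}
# Hypothetical manifest; all names and the image reference are placeholders.
cat > gateway-deployment.yaml <<'EOF'
apiVersion: apps/v1
kind: Deployment
metadata:
  name: claude-gateway
spec:
  replicas: 2
  selector:
    matchLabels: { app: claude-gateway }
  template:
    metadata:
      labels: { app: claude-gateway }
    spec:
      containers:
        - name: gateway
          image: registry.example.com/claude-gateway:2.1.309
          command: ["claude", "gateway", "--config", "/etc/claude/gateway.yaml"]
          env:
            - { name: CLAUDE_CONFIG_DIR, value: /tmp/.claude }
          # Every key in the Secret becomes an environment variable.
          envFrom:
            - secretRef: { name: gateway-secrets }
          ports:
            - containerPort: 8080
          readinessProbe:
            httpGet: { path: /readyz, port: 8080 }
          livenessProbe:
            httpGet: { path: /healthz, port: 8080 }
          volumeMounts:
            - { name: config, mountPath: /etc/claude, readOnly: true }
      volumes:
        # Assumption: the ConfigMap has a key named gateway.yaml.
        - name: config
          configMap: { name: gateway-config }
EOF
# Apply it with: kubectl apply -f gateway-deployment.yaml
```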

For a worked example on AWS, covering ECS Fargate or EKS, Amazon RDS, and AWS Secrets Manager, see [Deploy on AWS](/docs/en/claude-apps-gateway-on-aws).

Prefer the platform's workload identity over static keys; the [`upstreams` reference](/docs/en/claude-apps-gateway-config#upstreams) has per-platform setup details.

### Cloud Run

To run the gateway on Cloud Run, configure the service as follows:

* Leave `listen.port` at its default of `8080`, which matches Cloud Run's default `PORT`, or set `port: ${PORT}`
* Set `listen.public_url` to the `https://` origin of an internal load balancer, because `/login` [rejects public addresses](/docs/en/claude-apps-gateway#prerequisites) and the `*.run.app` URL resolves to one. You can use the Cloud Run URL if `*.run.app` resolves privately on your network, through Private Service Connect and a Cloud DNS private zone.
* Mount the config as a secret volume
* Set `min-instances: 1` to avoid a cold OIDC discovery on first request
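
The settings above might map to a `gcloud` call like this sketch. The `deploy_gateway` helper, the service name `claude-gateway`, the secret name `gateway-config`, and the internal ingress setting are assumptions, and database networking, the load balancer, and invoker permissions are left out.

```bash theme={null}
# Hypothetical helper. $1 is the image reference, $2 is the region.
# --set-secrets mounts the assumed gateway-config secret as the config file.
deploy_gateway() {
  gcloud run deploy claude-gateway \
    --image="$1" \
    --region="$2" \
    --port=8080 \
    --min-instances=1 \
    --ingress=internal \
    --set-secrets=/etc/claude/gateway.yaml=gateway-config:latest
}

# Usage: deploy_gateway registry.example.com/claude-gateway:2.1.309 us-central1
```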

For a complete worked example on Google Cloud, covering Cloud Run or GKE, Cloud SQL, and Secret Manager, see [Deploy on Google Cloud](/docs/en/claude-apps-gateway-on-gcp).

### Push the gateway URL to developer machines

Once the gateway is serving, push `forceLoginMethod`, `forceLoginGatewayUrl`, and `parentSettingsBehavior: "merge"` to each developer's machine through managed settings, via MDM or by writing the per-OS `managed-settings.json` directly.
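
If you generate the file yourself, a sketch like this can template the three keys. `render_managed_settings` is a hypothetical helper, placing the keys at the top level is an assumption, and the `forceLoginMethod` value is left as an argument because this page doesn't state it.

```bash theme={null}
# Hypothetical helper: prints managed settings JSON to stdout.
# $1 is the forceLoginMethod value, $2 is the gateway URL.
# Assumption: the three keys sit at the top level, and neither argument needs JSON escaping.
render_managed_settings() {
  cat <<EOF
{
  "forceLoginMethod": "$1",
  "forceLoginGatewayUrl": "$2",
  "parentSettingsBehavior": "merge"
}
EOF
}

# Usage, with placeholder values:
#   render_managed_settings "$LOGIN_METHOD" https://gateway.internal.example.com > managed-settings.json
```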

Once you deploy these settings, Claude Code stops accepting a leftover API key or claude.ai login as a sign-in, so plan the push together with your sign-in instructions. [Administrator policy requires a Cloud gateway sign-in](/docs/en/errors#administrator-policy-requires-a-cloud-gateway-sign-in) describes the messages developers see.

See [where each mechanism stores the policy](/docs/en/managed-settings#where-each-mechanism-stores-the-policy) for the file paths, and [Client-side managed settings](/docs/en/claude-apps-gateway-config#client-side-managed-settings) for the Claude Desktop `bootstrapUrl` equivalent.

### Large rollouts

Sign-in is rate limited per client IP address, and the defaults suit a small team. Each address gets 30 sign-in starts and 10 code submissions every 10 minutes.

A rollout to thousands of developers can reach those limits on the first morning, for one of two reasons:

* **The gateway can't see past your load balancer**: without [`listen.trusted_proxies`](/docs/en/claude-apps-gateway-config#listen), every developer appears to come from the load balancer's address and shares one limit
* **Many developers share a few NAT or VPN egress addresses**: they share those addresses' limits

If the load balancer [belongs in `listen.trusted_proxies`](/docs/en/claude-apps-gateway-config#listen), list it before you change anything else. If developers still share addresses, raise [`rate_limits`](/docs/en/claude-apps-gateway-config#http-tuning).

To size the `max` value of each limit, divide the developers by the egress addresses they share. Estimate how many of the developers on one address sign in within one `window_seconds` period, which is 10 minutes by default. Then double that number to cover retries and developers who sign in to both Claude Code and Claude Desktop.

For example, 10,000 developers behind 4 egress addresses sign in evenly over an hour. That is 2,500 developers per address and about 420 of them in each 10 minutes, which you double and round up to 1,000. The example below sets both limits to 1,000:

```yaml theme={null}
rate_limits:
  device_authorization: { max: 1000, window_seconds: 600 }
  device_verify: { max: 1000, window_seconds: 600 }
```
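
To repeat the estimate with your own numbers, you could script it. `ceil_div` and `size_limit` are hypothetical helpers, and the sketch assumes developers spread evenly across egress addresses and across the rollout period.

```bash theme={null}
# Hypothetical helper: integer division, rounded up.
ceil_div() { echo $(( ($1 + $2 - 1) / $2 )); }

# Hypothetical helper. Arguments: developers, egress addresses,
# rollout length in minutes, rate-limit window in minutes.
# Assumption: sign-ins are spread evenly.
size_limit() {
  per_address=$(ceil_div "$1" "$2")
  per_window=$(ceil_div $(( per_address * $4 )) "$3")
  echo $(( per_window * 2 ))  # doubled for retries and second-app sign-ins
}

size_limit 10000 4 60 10  # prints 834, which you round up to 1,000
```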

`device_verify` is what stops someone from guessing another developer's sign-in code, so raise it only as far as your estimate needs. Even at these limits, a code is 8 characters from a 20-character alphabet and expires after 10 minutes, so guessing stays impractical; see [User-code brute-force resistance](#user-code-brute-force-resistance).
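
A rough calculation shows the margin. It assumes codes are uniformly random and that one address uses its whole allowance in a single window. Here $m$ is the `device_verify` `max` and $N$ is the number of codes outstanding at once; both symbols are introduced for this sketch.

$$
P(\text{any hit}) \le \frac{N \cdot m}{20^{8}}, \qquad
N = 1,\; m = 1000 \;\Rightarrow\; \frac{1000}{2.56 \times 10^{10}} \approx 3.9 \times 10^{-8}
$$

The bound grows linearly in both $m$ and $N$, which is the reason to raise the limit no further than needed.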

When your IdP issues refresh tokens, Claude Code renews sessions silently, so you can lower both limits again after the rollout. Without refresh tokens, developers sign in again every [`session.ttl_hours`](/docs/en/claude-apps-gateway-config#session). In that case, leave both limits raised and size them to cover those repeat sign-ins too.

From v2.1.274, these messages appear when developers reach a sign-in limit:

* **Claude Code** shows `The gateway is limiting sign-in attempts right now` for the `rate_limits.device_authorization` limit.
* **The gateway's verification page** shows `Too many attempts came from your network` for the `rate_limits.device_verify` limit.
* **The gateway** logs a `sign-in refused` line for either limit, naming the setting to change.

## Operations

Once the gateway is serving traffic, day-to-day operation consists of reading its logs, probing its health, and rotating its secrets on your schedule.

### Logs

A Claude apps gateway writes two streams to stderr:

* **Audit events**: single-line JSON per security-relevant event. Pipe stderr to your log aggregator.

  The events emitted include `config.load`, `session.mint`, `session.refresh`, `device.authorize`, `device.verify`, `device.callback`, `device.token`, `auth.denied`, `access.denied`, `access.public_client`, `inference`, `managed.serve`, `desktop_bootstrap.serve`, `desktop_bootstrap.denied`, `spend.blocked`, `spend.metered`, `guardrail.trace`, `admin.denied`, `admin.limit.upsert`, and `admin.limit.delete`. Fields vary by event:

  * Successful mint and refresh events carry `sub`, `email`, `client_ip`, and the result
  * `auth.denied` and `access.denied` carry the reason and client IP, plus the request path for `auth.denied`, since no user identity exists at those denials. Two `access.denied` reasons change what the event carries:
    * `xff_unparseable`: the event also carries the `X-Forwarded-For` entry that couldn't be read
    * `client_ip_unknown`: the event carries no client IP, because the connection had no peer address while an `access_control` list was set
  * `access.public_client` carries the client IP of the first request per process to arrive from a public address while `access_control.allow_cidrs` is empty. The gateway serves the request as usual; the event signals that the gateway may be reachable from the public internet. See the [`access_control` reference](/docs/en/claude-apps-gateway-config#http-tuning) for what counts as public and for the recommended allow list.
  * `inference` records which upstream served the request, the response status, and any `upstream_request_id` or `upstream_cloud_request_id` to quote to the upstream's support. The gateway server needs Claude Code v2.1.295 or later for `upstream_request_id` and v2.1.311 or later for `upstream_cloud_request_id`.
  * `desktop_bootstrap.denied` records a rejected Claude Desktop bootstrap fetch with the reason (`not_configured`, `policy_not_opted_in`, or `no_policy_matched`) and the user's identity
  * `spend.metered` records a request's tokens and estimated cost when you [log spend by group](/docs/en/claude-apps-gateway-spend-limits#log-spend-by-group) with `admin.billing_group_tag`
  * `guardrail.trace` records [which filter fired](/docs/en/claude-apps-gateway-config#log-which-guardrail-filter-fired), without the matched text
  * `admin.denied` records a rejected admin-API auth attempt with the client IP, method, path, and one of these reasons, without the presented key material:
    * `invalid_key`: the `x-api-key` header matched no configured key
    * `bearer_rejected`: the request had only an `Authorization` header, and it didn't verify as a gateway session in `admin.admin_groups`
    * `no_credentials`: both headers were missing
* **Operational logs**: human-readable `[gateway]`-prefixed lines for boot, warnings, and upstream errors
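
Because both streams share stderr, a quick look at audit activity starts by separating them. This sketch counts audit events by name. `count_audit_events` and the Deployment name are hypothetical, and it assumes the `evt` field holds the event name.

```bash theme={null}
# Hypothetical helper: reads gateway stderr on stdin, skips lines without an
# evt field, and prints a count per event name, most frequent first.
# Assumption: evt holds the event name, such as auth.denied.
count_audit_events() {
  sed -n 's/^{.*"evt": *"\([^"]*\)".*/\1/p' | sort | uniq -c | sort -rn
}

# Usage, with a placeholder Deployment name:
#   kubectl logs deploy/claude-gateway | count_audit_events
```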

#### Set the operational log level

To change how much the operational log records, set the `CLAUDE_GATEWAY_LOG_LEVEL` environment variable to `debug`, `info`, `warn`, or `error`. The default is `info`. The gateway emits audit events at every level.

At `debug`, each sign-in and refresh also logs the names, not the values, of the claims in the id_token, plus the names of the userinfo claims when `userinfo_fallback` supplied any, so you can diagnose `email_claim` and `groups_claim` settings without logging PII.

#### Spot other programs using a developer's gateway token

To look for a program other than Claude Code that's using a developer's gateway token, check the `user_agent` field in that developer's `inference` audit events. Claude Code and Claude Desktop send a value that starts with `claude-cli/` or contains `Claude/`, so any other value points to another program. Requires Claude Code v2.1.340 or later on the gateway server.

A program can send the same value as Claude Code, and [the gateway can't verify which program is signing in](/docs/en/claude-apps-gateway#other-gateway-implementations). In the same `inference` events, these fields can also point to another program:

* `client_ip`: look for an address that's unusual for the developer.
* `request_id_from_client`: look for `true`, because the gateway generates the request ID for requests from Claude Code and Claude Desktop.
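
The `user_agent` and `request_id_from_client` checks can be combined into one filter, as in this sketch. `flag_unusual_clients` and the file name `gateway.log` are hypothetical, and it assumes the event name is in `evt` and that `request_id_from_client` is a JSON boolean.

```bash theme={null}
# Hypothetical helper: prints inference events whose user_agent doesn't look
# like Claude Code or Claude Desktop, or whose request ID came from the client.
# Assumptions: evt holds the event name; request_id_from_client is a boolean.
flag_unusual_clients() {
  awk '/"evt": *"inference"/ &&
       (!/"user_agent": *"(claude-cli\/|[^"]*Claude\/)/ ||
        /"request_id_from_client": *true/)'
}

# Usage: flag_unusual_clients < gateway.log
```

Treat the output as leads to review. An empty result doesn't prove that only Claude Code is using the token.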

To reject most other programs, turn on the [`require_loaded_settings`](/docs/en/claude-apps-gateway-config#reject-most-programs-other-than-claude-code) setting.

#### Write operational logs as JSON

If your log collector reads each line's level from a JSON field, set `CLAUDE_GATEWAY_LOG_FORMAT=json` in the gateway's environment. Requires Claude Code v2.1.319 or later on the gateway server.

Each operational log line is then one object with `severity`, `time`, and `message`:

```json theme={null}
{"severity":"INFO","time":"2026-11-04T17:03:21.512Z","message":"claude gateway listening on http://0.0.0.0:8080"}
```

`severity` is the log level in capitals, with `warn` written as `WARNING`.

On every start, the gateway also writes one `WARNING` line reminding you to keep it off the public internet, whatever your network setup. To hide it, set `CLAUDE_GATEWAY_LOG_LEVEL=error` in the gateway's environment; your collector then gets only the operational log's `ERROR` lines.

Audit events, which also go to stderr, don't change. They carry `ts` and `evt`, and no `severity`.

### Health

To monitor each replica, use `GET /healthz` as a liveness probe and `GET /readyz` as a readiness probe. `/readyz` verifies the store is reachable. If you set a [readiness grace period](#readiness-grace-period), `/readyz` keeps reporting ready for up to that long after the store stops answering.

Both endpoints are exempt from `access_control.allow_cidrs`, so probes keep working on a locked-down listener.
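
To check a single replica by hand, something like this sketch queries both endpoints. `probe` and `REPLICA_URL` are hypothetical names, and it assumes a failing check answers with an HTTP error status.

```bash theme={null}
# Hypothetical helper. $1 is the replica's base URL, $2 is the endpoint path.
# Assumption: a failing check returns HTTP 400 or above, which makes curl -f fail.
probe() {
  if curl -fsS -o /dev/null --max-time 5 "$1$2"; then
    echo "$2: ok"
  else
    echo "$2: failing"
  fi
}

if [ -n "${REPLICA_URL:-}" ]; then
  probe "$REPLICA_URL" /healthz
  probe "$REPLICA_URL" /readyz
fi
```

A passing `/healthz` with a failing `/readyz` suggests the process is up but can't reach the store.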

### Concurrent upstream requests

By default, each gateway replica sends at most 256 requests upstream at the same time. A streaming response counts against the limit until the stream ends.

A request that arrives while a replica is at the limit waits inside the gateway for a free slot. The developer sees a response that is slow to start or appears to hang. On a `provider: anthropic` upstream, a request that waits longer than [`timeouts.upstream_ttfb_ms`](/docs/en/claude-apps-gateway-config#http-tuning) gives up on that upstream, and fails with a 502 when no later upstream serves it.

The startup log line that contains `upstream requests:` shows the limit in effect. While a replica has more requests open than the limit, it also logs a warning that contains `client requests are open`, at most once a minute.

To serve more requests at once, you have two options:

* Add replicas.
* Raise the limit on each replica. Set the `BUN_CONFIG_MAX_HTTP_REQUESTS` environment variable on the gateway container to a whole number from 1 to 65535, then restart the container.

A replica fills its limit at a request rate of about the limit divided by the average number of seconds a request stays open. For example, if requests stay open for 10 seconds on average, a replica at the default limit of 256 fills it at about 26 requests a second.
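
Turned around, the same relationship gives a rough replica count: open requests are about the request rate times the average time each stays open. `replicas_needed` is a hypothetical helper, the rate of 100 requests a second is an example value, and the sketch assumes even load balancing with no headroom.

```bash theme={null}
# Hypothetical helper. Arguments: peak requests per second,
# average seconds a request stays open, per-replica limit.
# Assumption: requests spread evenly across replicas.
replicas_needed() {
  open_requests=$(( $1 * $2 ))
  echo $(( (open_requests + $3 - 1) / $3 ))  # round up
}

replicas_needed 100 10 256  # prints 4
```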

If you autoscale on CPU, a replica at the limit queues requests without triggering a scale-out, so set the target below the CPU level your replicas show when they log the `client requests are open` warning.

> [!WARNING]
>
> Every open request holds memory in the gateway process while it streams and while it waits for a slot. If you keep the limit at 256, memory on an overloaded replica still grows, because waiting requests keep their request bodies. Size the container's memory for the number of requests open at peak, and watch memory when you change the limit. A replica that runs out of memory is killed and drops every stream it holds.

In a load test with [`load_test_mode`](/docs/en/claude-apps-gateway-config#load_test_mode), requests don't wait at this limit, but a replica still logs the `client requests are open` warning.

### Keep `API_TIMEOUT_MS` above the gateway's time to first byte

If you lower [`API_TIMEOUT_MS`](/docs/en/network-config#streaming-idle-watchdogs) to retry an unanswered request sooner, keep it above the time the gateway takes to send the first bytes of a streaming response. A request that waits longer times out, and so does each retry that waits as long, so the turn can end with `Request timed out`.

Set the value for the upstream you use:

* **`provider: anthropic`**: set `API_TIMEOUT_MS` above the longest time your upstream takes to send its first event.
* **Every other upstream**: set it more than 20 seconds above the longest time your upstream takes to return response headers. For a gateway older than v2.1.229, use the `provider: anthropic` rule.

On top of that time, allow for any [wait for a free slot](#concurrent-upstream-requests) and for the wait on a down upstream before [failover](/docs/en/claude-apps-gateway-config#multiple-upstreams). Keep the value above the longest [non-streaming request](/docs/en/network-config#streaming-idle-watchdogs) too.
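
These rules add up to a floor that `API_TIMEOUT_MS` should stay above, as in this sketch. `timeout_floor_ms` is a hypothetical helper, and the durations in the example call are illustrative values, so substitute your own measurements.

```bash theme={null}
# Hypothetical helper. Arguments, with durations in seconds:
#   $1 "anthropic" or "other" (use "anthropic" for gateways older than v2.1.229)
#   $2 longest wait for the first event (anthropic) or response headers (other)
#   $3 longest wait for a free slot
#   $4 longest wait on a down upstream before failover
#   $5 longest non-streaming request
timeout_floor_ms() {
  floor=$(( $2 + $3 + $4 ))
  if [ "$1" != anthropic ]; then floor=$(( floor + 20 )); fi
  if [ "$5" -gt "$floor" ]; then floor=$5; fi
  echo $(( floor * 1000 ))
}

timeout_floor_ms other 30 10 5 40  # prints 65000; set API_TIMEOUT_MS above this
```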

### Retry an unanswered request sooner with the first-byte deadline

To make Claude Code retry an unanswered streaming request sooner, give it a first-byte deadline by setting [`CLAUDE_STREAM_FIRST_BYTE_TIMEOUT_MS`](/docs/en/env-vars) on your developers' machines. The deadline limits how long the first attempt waits for response headers. Without it, that attempt can wait 5 to 6 minutes by default. Requires Claude Code v2.1.307 or later on the developer's machine.

Set the variable to a positive whole number of milliseconds, in a [gateway policy's `env` block](#deliver-the-value-in-a-policy) or a developer's shell. Keep the value above your gateway's longest [time to first byte](#keep-api_timeout_ms-above-the-gateways-time-to-first-byte), or Claude Code can abort and re-send healthy requests whose headers take longer. This example sets 60 seconds in a developer's shell:

```bash theme={null}
export CLAUDE_STREAM_FIRST_BYTE_TIMEOUT_MS=60000
```

Keep `API_TIMEOUT_MS` well above the [body idle timeout](/docs/en/network-config#streaming-idle-watchdogs), or one unanswered re-send can end the turn with [No response from API](/docs/en/errors#no-response-from-api).

To confirm the deadline fired, have a developer start Claude Code with [debug logging](/docs/en/network-config#verify-your-configuration), then search the log for `[first-byte] no response headers`.
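
The square brackets in that message are special in a regular expression, so a fixed-string search is the safer choice. In this sketch, `count_first_byte_aborts` and the log path are hypothetical.

```bash theme={null}
# Hypothetical helper: counts log lines that contain the deadline message.
# -F matches the brackets literally; "|| true" keeps a zero count from failing.
count_first_byte_aborts() {
  grep -F -c '[first-byte] no response headers' "$1" || true
}

# Usage, with a placeholder path: count_first_byte_aborts /path/to/debug.log
```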

### Outage behavior

If Postgres goes down, the gateway itself keeps serving signed-in developers, but new sign-ins fail. Whether developers actually keep working depends on how your orchestrator handles readiness:

* **Existing sessions**: bearer tokens validate locally with the JWT secret, session refreshes don't touch the store, and the gateway process can still serve inference
* **New sign-ins**: fail until Postgres recovers, because the device flow and its rate-limit counters live in Postgres
* **[Spend-limit enforcement](/docs/en/claude-apps-gateway-spend-limits#postgres-availability)**: fails open by default during the outage, so inference still flows; set `enforcement.fail_closed_on_error: true` if you'd rather block inference than run unmetered
* **Readiness**: by default `/readyz` reports not-ready as soon as Postgres is unreachable, so every replica fails its readiness check at once. Where traffic only reaches replicas that pass the check, all traffic, including inference the gateway could still serve, fails until Postgres recovers. The liveness probe on `/healthz` keeps passing throughout.

If your IdP goes down, existing sessions work until `ttl_hours` elapses, and new logins fail. A session refresh gets a try-again response and succeeds once the IdP is back. Set a longer `ttl_hours` if your IdP has frequent maintenance windows.

#### Readiness grace period

To keep signed-in developers working through a short Postgres outage such as a database failover, set [`store.readiness_grace_seconds`](/docs/en/claude-apps-gateway-config#store) to longer than the failover takes, for example `300`. With spend limits on and the default fail-open behavior, requests through a replica that stays ready are unmetered until Postgres recovers, so use the lowest value that still covers your failover. If you set [`enforcement.fail_closed_on_error: true`](/docs/en/claude-apps-gateway-config#enforcement), the gateway refuses signed-in developers' inference with a `429` and the `spend limit unavailable` message until Postgres recovers, even while replicas still pass their readiness check.

The setting requires Claude Code v2.1.282 or later on the gateway server. An earlier gateway refuses to start when it finds the key, so upgrade every replica before you add it. [Upgrades](#upgrades) covers rolling back.
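
As a sketch, this fragment favors availability during a failover and accepts unmetered requests while Postgres is down. The file name `outage.yaml` is hypothetical, and `300` is only the example value, so size it to your own failover time.

```bash theme={null}
# Hypothetical fragment file; merge the keys into gateway.yaml.
cat > outage.yaml <<'EOF'
store:
  # Assumption: failover finishes in under 5 minutes.
  readiness_grace_seconds: 300
enforcement:
  # false keeps the fail-open behavior; true refuses inference with a 429.
  fail_closed_on_error: false
EOF
```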

Pointing the readiness probe at `/healthz` instead also keeps replicas in service through an outage. However, `/healthz` never reports not-ready, so a replica whose Postgres connection doesn't recover keeps passing the probe too.

### JWT secret rotation

Rotate the signing secret in stages so existing sessions stay valid:

1. Generate a new secret. Set the `session.jwt_secret` field to an array with the old secret first and the new secret last, then roll the deployment.
2. After every replica has restarted, move the new secret to the front of the array and roll again. New tokens sign with the new secret; old tokens still verify.
3. After every replica has restarted a second time, wait the `ttl_hours` lifetime plus a margin. Then remove the old secret and roll again.
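
The three stages differ only in the order and contents of the array, as this sketch shows. `jwt_stage` is a hypothetical name, and `<JWT_OLD>` and `<JWT_NEW>` are placeholders for the two secrets.

```bash theme={null}
# Hypothetical helper: prints the session block for rotation stage 1, 2, or 3.
# The <...> entries are placeholders for the old and new secrets.
jwt_stage() {
  case "$1" in
    1) set -- JWT_OLD JWT_NEW ;;  # old still signs; replicas learn the new secret
    2) set -- JWT_NEW JWT_OLD ;;  # new signs; old tokens still verify
    3) set -- JWT_NEW ;;          # old removed after ttl_hours plus a margin
    *) return 1 ;;
  esac
  printf 'session:\n  jwt_secret:\n'
  printf '    - <%s>\n' "$@"
}

jwt_stage 1
```

Stage 1 matters during a rolling update: every replica learns the new secret before any replica signs with it, so no replica receives a token it can't verify.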

To make everyone sign in again at once, revoke refresh tokens in your IdP, then replace the whole `session.jwt_secret` value with a new secret and roll the deployment.

To offboard one developer, disable them in your IdP and revoke their refresh token. If the IdP refuses their next refresh, their session ends within the `ttl_hours` lifetime.

### Postgres

The gateway stores its state in a PostgreSQL database:

* **Database**: PostgreSQL itself, self-hosted or managed, at the [minimum version](/docs/en/claude-apps-gateway#prerequisites) or later. Databases that only implement the Postgres protocol, such as distributed SQL databases, aren't supported.
* **Address**: `store.postgres_url` takes one host. If the database has several nodes, use the address in front of them, such as your managed service's endpoint, a load balancer, or a virtual IP. Set a [readiness grace period](#readiness-grace-period) longer than a failover takes.
* **TLS**: set `sslmode=verify-full` in the `store.postgres_url` value, with a host name that's in the database's certificate. Add the database's CA certificate to the file that [`NODE_EXTRA_CA_CERTS`](/docs/en/network-config#custom-ca-certificates) points to. The [Google Cloud guide](/docs/en/claude-apps-gateway-on-gcp) uses `sslmode=require`, which encrypts the connection without verifying the certificate.
* **Role**: the gateway applies its own schema migrations at boot and on every upgrade, so its database role needs rights to create and alter tables. Point it at a database or schema dedicated to the gateway to keep that grant narrow.
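
One way to meet the TLS and role points is a dedicated database owned by the gateway's role, reached over a verified connection. In this sketch, the role, database, and host names, the CA path, the file name `setup.sql`, and the `GATEWAY_POSTGRES_URL` variable are all placeholders.

```bash theme={null}
# Hypothetical setup script for an administrator to run with psql.
# Owning a dedicated database lets the role create and alter its own tables.
cat > setup.sql <<'EOF'
CREATE ROLE gateway LOGIN PASSWORD 'replace-me';
CREATE DATABASE gateway OWNER gateway;
EOF

# Placeholder host; it must appear in the database's certificate.
# Assumption: gateway.yaml sets store.postgres_url from this variable.
export GATEWAY_POSTGRES_URL='postgres://gateway:replace-me@db.internal.example.com:5432/gateway?sslmode=verify-full'

# Placeholder path to a file that includes the database's CA certificate.
export NODE_EXTRA_CA_CERTS=/etc/claude/db-ca.pem
```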

The gateway keeps these data tables plus a `_migrations` table, all created by its boot-time migrations:

| Table | Contents | Retention |
| - | - | - |
| `kv` | Device grants (10-minute TTL) and rate-limit counters | TTL per row |
| `spend` | Per-principal period-to-date spend counters, in cents | `admin.spend_retention_months`, default 13 |
| `spend_limits` | Configured spend caps and pooled budgets | Until deleted via the API |
| `admin_audit` | Admin API mutation trail | `admin.audit_retention_days`, default 365 |
| `principal_emails` | Each principal's last-seen email, display name, and IdP groups. Contains PII. | `admin.identity_retention_days` since last activity, default 90 |
| `principal_groups` | From gateway v2.1.317, the IdP groups in each principal's tokens, by UTC day. Contains PII. | `admin.identity_retention_days` from the row's day, default 90 |
| `pooled_spend` | From gateway v2.1.316, each group's monthly spend against its pooled budget, in cents. | `admin.spend_retention_months`, default 13 |

A 30-second loop expires `kv` rows past their TTL, and an hourly sweep enforces the retention windows on the spend tables.

If you use spend limits, back up the database regularly, because you lose spend tracking and caps if you lose the database.

#### Size the connection pool

Each replica opens up to [`store.max_connections`](/docs/en/claude-apps-gateway-config#store) Postgres connections, five by default. Keep replicas × `store.max_connections` at or below the connections the database has left for the gateway:

* **Replicas**: count the most that run at once. Start from your autoscaling maximum, or your replica count if you don't autoscale, and add the extra replicas a rolling update starts before it stops old ones. On Amazon ECS with default settings, and on Cloud Run, the extra replicas can match the number already running, which doubles the count.
* **Connections left**: take the database's `max_connections`, then subtract what the database reserves and what other clients hold. PostgreSQL reserves `superuser_reserved_connections`, three by default. A managed service can reserve more, so check its documentation.

For example, take an autoscaling maximum of six, rolling updates that start at most two extra replicas, and the default pool of five. That needs (6 + 2) × 5 = 40 connections. A database with a `max_connections` of 50 and two connections held by other clients has 50 − 3 − 2 = 45 left, so the total fits.
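
The same arithmetic can be sketched as a small script to rerun when you change autoscaling limits. The function and parameter names are hypothetical, and the defaults are the pool size of five and the three reserved connections described above.

```python
def connections_needed(max_replicas: int, extra_replicas: int, pool_size: int = 5) -> int:
    """Hypothetical helper: peak connections while a rolling update overlaps replicas."""
    return (max_replicas + extra_replicas) * pool_size


def connections_left(max_connections: int, other_clients: int, reserved: int = 3) -> int:
    """Hypothetical helper: connections the database has left for the gateway."""
    return max_connections - reserved - other_clients


needed = connections_needed(max_replicas=6, extra_replicas=2)
left = connections_left(max_connections=50, other_clients=2)
print(needed, left, needed <= left)  # 40 45 True

# Largest store.max_connections that still fits with 8 replicas running at once.
largest_pool = left // (6 + 2)
print(largest_pool)  # 5
```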

If your total doesn't fit, change one of these:

* **The database**: raise its `max_connections`
* **The replicas**: run fewer, or have your orchestrator start fewer extra replicas in a rolling update
* **The pool**: lower `store.max_connections`, but with [spend limits](/docs/en/claude-apps-gateway-spend-limits) on, keep it large enough for each replica's load. Otherwise spend checks can [time out](/docs/en/claude-apps-gateway-spend-limits#postgres-availability) waiting for a connection, and the gateway logs `spend check failed: spend precheck timed out`.

### Let open requests finish when a replica stops

When your orchestrator stops a replica with `SIGTERM`, as in a rolling restart or a scale-in, the gateway stops accepting new connections. It lets requests and streams already in flight finish within a drain window, 25 seconds by default. Draining requires gateway v2.1.274 or later.

If requests are still open when the drain window ends, the gateway closes them and logs a warning that contains `drain window over after`.

To give long streams more time on Kubernetes and Amazon ECS, raise both of these together:

* **The drain window**: set the `CLAUDE_GATEWAY_DRAIN_TIMEOUT_MS` environment variable on the gateway container to a positive whole number of milliseconds, such as `110000`
* **Your orchestrator's grace period**: `terminationGracePeriodSeconds` on Kubernetes, or `stopTimeout` on Amazon ECS

The grace period defaults to 30 seconds on both platforms. Keep it at least 5 seconds longer than the drain window, or the orchestrator kills the gateway before the drain finishes. On Kubernetes, add the duration of any `preStop` hook as well, because the grace period starts counting before the hook runs.

Your platform may also cap how long the drain can run:

* **Amazon ECS on Fargate**: `stopTimeout` allows at most 120 seconds
* **Cloud Run**: stops an instance 10 seconds after `SIGTERM`, so open streams get at most 10 seconds there, whatever the drain window is
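
To see how the drain window, the 5-second margin, and a `preStop` hook add up, here is a minimal sketch. The helper name and the 10-second hook are hypothetical; the other numbers come from this section.

```python
import math

MARGIN_S = 5  # grace period must outlast the drain window by at least this much
FARGATE_MAX_STOP_TIMEOUT_S = 120


def min_grace_seconds(drain_timeout_ms: int, pre_stop_s: int = 0) -> int:
    """Hypothetical helper: shortest grace period that lets the drain finish."""
    # The Kubernetes grace period also covers the time spent in preStop.
    return math.ceil(drain_timeout_ms / 1000) + MARGIN_S + pre_stop_s


print(min_grace_seconds(25_000))                  # 30, the platform default
print(min_grace_seconds(110_000))                 # 115, within the Fargate cap
print(min_grace_seconds(110_000, pre_stop_s=10))  # 125, with a hypothetical hook

# Longest drain window that keeps the margin under Fargate's stopTimeout cap.
max_fargate_drain_ms = (FARGATE_MAX_STOP_TIMEOUT_S - MARGIN_S) * 1000
print(max_fargate_drain_ms)  # 115000
```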

### Upgrades

Replicas are stateless, so a [rolling restart](#let-open-requests-finish-when-a-replica-stops) loses no gateway state. The new binary migrates the database schema at boot. When you roll back, a prior binary ignores migrations it doesn't know.

Before you roll back, remove any config key that a later release added, or the prior binary can fail to boot. For a policy's `code` key, [change it back to `cli`](/docs/en/claude-apps-gateway-config#choose-cli-or-code) instead of removing it.

> [!WARNING]
>
> Removing only the `groups` key from an upstream leaves that upstream open to every developer. See [what to remove before you roll back](/docs/en/claude-apps-gateway-config#roll-back-a-gateway-that-uses-groups).
>
> After you remove the `admin.billing_group_tag` key and redeploy, wait for [`session.ttl_hours`](/docs/en/claude-apps-gateway-config#session) to pass before you roll back to a version earlier than v2.1.327. Otherwise, requests that still send a group can fail with a `400` until the developer's sign-in renews or they run `/login`.
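
One way to find keys to review before a rollback is to compare the current config with the last one that booted on the prior release. This sketch assumes both files are already parsed into dictionaries and that `upstreams` is a list. The helper and the sample values are hypothetical.

```python
def dotted_keys(node, prefix: str = "") -> set[str]:
    """Hypothetical helper: collect every key path in a parsed config."""
    keys = set()
    if isinstance(node, dict):
        for key, value in node.items():
            path = f"{prefix}.{key}" if prefix else key
            keys.add(path)
            keys |= dotted_keys(value, path)
    elif isinstance(node, list):
        for item in node:
            # Collapse list positions so reordered entries don't count as new keys.
            keys |= dotted_keys(item, f"{prefix}[]")
    return keys


# Hypothetical values; assumes upstreams is a list of mappings.
known_good = {
    "admin": {"audit_retention_days": 365},
    "upstreams": [{"provider": "anthropic"}],
}
current = {
    "admin": {"audit_retention_days": 365, "billing_group_tag": "team"},
    "upstreams": [{"provider": "anthropic", "groups": ["eng"]}],
}

added = sorted(dotted_keys(current) - dotted_keys(known_good))
print(added)  # ['admin.billing_group_tag', 'upstreams[].groups']
```

Treat the output as a review list rather than a delete list. Both keys in this sample need more than removal, as the warning describes.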

Because you pin the gateway's version in your own image, fixes in new Claude Code releases, including security fixes, reach your deployment only when you update the pin and redeploy. Include the gateway in the same patching cadence you use for other services that hold production credentials.

## Security

This section answers the questions a security review asks: what data flows through the gateway and where it goes, which attacks the design defends against, and which answers belong in a compliance questionnaire.

### Data flow

This table shows where each kind of data goes:

| Data | Path | Sent to Anthropic by the gateway |
| - | - | - |
| Inference (prompts, completions) | CLI → gateway → your upstream | Depends on your upstreams, as described after this table |
| Telemetry (OTLP metrics, plus [opt-in logs and traces](/docs/en/claude-apps-gateway-config#telemetry)) | CLI → gateway → your collector | Never |
| Identity (email, groups, sub) | IdP → gateway → CLI; the CLI stamps it on OTLP exports. If you turn on [`forward_user_identity`](/docs/en/claude-apps-gateway-config#per-user-identity-headers-for-a-proxy-you-run), the gateway also sends the developer's email and IdP subject as headers to your proxy | Never |
| Managed settings | Your gateway YAML → CLI | Some settings can reach Anthropic when your prompts do, because Claude Code sends them to the model. Examples are permission rules, auto mode settings, and instructions in the [`claudeMd`](/docs/en/settings-reference#claudemd) key |
| Audit log | Gateway stderr → your aggregator | Never |

To see whether model requests, including prompts, reach Anthropic, check which [upstreams](/docs/en/claude-apps-gateway-config#upstreams) you configure:

* Anthropic processes requests sent to the Claude API, Claude Platform on AWS, Claude Models on Google Cloud (Anthropic managed), and Microsoft Foundry.
* On Google Cloud's Agent Platform, [some Claude models](https://support.claude.com/en/articles/18466110-compare-cloud-providers) also require you to turn on sharing prompts and responses with Anthropic.
* On both Agent Platform and Amazon Bedrock, Covered Models, such as Claude Fable and Mythos models, require [at least 30 days of data retention](https://support.claude.com/en/articles/15425695-covered-models) by default.

### Threat model summary

The gateway sits inside your network perimeter, but individual developer laptops aren't treated as trusted. The design accounts for this in three ways:

* Developers hold short-lived JWTs instead of raw upstream keys. The CLI-to-gateway leg uses the RFC 8628 device grant, and the gateway's authorization-code exchange with the IdP uses Proof Key for Code Exchange (PKCE) in the default configuration, so an intercepted IdP authorization code can't be redeemed without the gateway's code verifier.
* The device-verification page enforces same-origin POST and a per-IP rate limit per RFC 8628 §5.1. See [User-code brute-force resistance](#user-code-brute-force-resistance).
* The gateway's requests to your IdP, your OTLP collectors, and `provider: anthropic` upstreams go through a [server-side request forgery (SSRF) guard](#ssrf-guard).
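
To show why PKCE protects an intercepted code, here is a minimal sketch of the RFC 7636 `S256` method. The function names are hypothetical.

```python
import base64
import hashlib
import hmac
import secrets


def s256_challenge(verifier: str) -> str:
    """RFC 7636 S256: unpadded base64url of SHA-256(verifier)."""
    digest = hashlib.sha256(verifier.encode("ascii")).digest()
    return base64.urlsafe_b64encode(digest).rstrip(b"=").decode("ascii")


def idp_accepts(stored_challenge: str, presented_verifier: str) -> bool:
    """Hypothetical IdP-side check when a client redeems the code."""
    return hmac.compare_digest(stored_challenge, s256_challenge(presented_verifier))


# The client keeps the verifier and sends only the challenge through the browser.
verifier = secrets.token_urlsafe(32)
challenge = s256_challenge(verifier)

print(idp_accepts(challenge, verifier))   # True
# An attacker who saw the browser traffic has the challenge, not the verifier.
print(idp_accepts(challenge, challenge))  # False
```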

Two threats are out of scope because they target infrastructure that you secure:

* **A compromised gateway host**: the host holds the upstream credential and distributes [managed settings](/docs/en/claude-apps-gateway-config#managed) to every connected developer, so control over the gateway's configuration is comparable to control over your mobile device management (MDM) system. The CLI's [approval dialog](/docs/en/server-managed-settings#security-approval-dialogs) for shell-capable settings limits silent changes but doesn't replace host security.
* **A malicious OIDC provider**: the provider signs the id_tokens the gateway trusts, so it can assert any identity.

#### SSRF guard

The SSRF guard covers the gateway's requests to your IdP, your OTLP collectors, and `provider: anthropic` upstreams. It resolves the hostname, blocks link-local and cloud-metadata addresses, and pins the connection to the resolved IP, so those requests can't be redirected to cloud metadata endpoints. By default, it also blocks loopback and `0.0.0.0`.

The guard allows RFC 1918 private ranges, because IdPs and OTLP collectors commonly live on private IPs.
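
The resolve, check, and pin steps can be sketched as follows. This illustrates the technique with the default blocks and isn't the gateway's code. The function names are hypothetical, and the extra metadata list is sample data.

```python
import ipaddress
import socket

# Sample metadata address outside link-local space: EC2's IPv6 one.
EXTRA_METADATA = {ipaddress.ip_address("fd00:ec2::254")}


def is_blocked(addr: str) -> bool:
    """Hypothetical helper: True when the address must not be contacted."""
    ip = ipaddress.ip_address(addr)
    # Unwrap ::ffff:a.b.c.d so an IPv4 address can't hide inside IPv6 syntax.
    if ip.version == 6 and ip.ipv4_mapped is not None:
        ip = ip.ipv4_mapped
    if ip.is_link_local or ip in EXTRA_METADATA:  # covers 169.254.169.254
        return True
    # Loopback and 0.0.0.0 are blocked by default.
    return ip.is_loopback or ip.is_unspecified


def resolve_and_pin(host: str, port: int) -> str:
    """Hypothetical helper: resolve once and return the IP to connect to."""
    infos = socket.getaddrinfo(host, port, type=socket.SOCK_STREAM)
    addrs = [info[4][0] for info in infos]
    if any(is_blocked(addr) for addr in addrs):
        raise PermissionError(f"{host} resolves to a blocked address")
    return addrs[0]


print(is_blocked("169.254.169.254"))  # True
print(is_blocked("10.0.0.5"))         # False, RFC 1918 is allowed
```

The caller connects to the returned IP instead of resolving the name again, so a DNS answer that changes after the check has no effect.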

The check works differently in these setups:

* **Upstreams other than `provider: anthropic`**: when it loads the config, the gateway refuses a `base_url` that names a blocked address or a metadata hostname. The provider's SDK then connects without the DNS check.
* **[Proxy-only egress](/docs/en/claude-apps-gateway-config#proxy-only-egress)**: the address check moves to your forward proxy. The gateway sends it hostnames, and the proxy's allowlist must refuse the blocked destinations.
* **[Connecting to the IdP by hostname](/docs/en/claude-apps-gateway-config#connect-to-the-idp-by-hostname)**: the address check moves to your forward proxy for the IdP requests it carries. The proxy must refuse the blocked destinations for those too.
* **`CLAUDE_GATEWAY_ALLOW_LOOPBACK=1` in the gateway's environment**: the gateway relaxes the loopback block for every operator-configured URL. It also skips the boot-time check that warns when the pod can reach the cloud metadata endpoint.

Allow loopback only when the gateway must reach something there, such as a local-development IdP or a sidecar OTLP collector on `localhost`. Prefer giving the collector its own internal address.

If you add your own egress controls, let the gateway reach the metadata server whenever it uses instance-metadata credentials such as workload identity.

### User-code brute-force resistance

The `user_code` a developer types into the `/device` verification page is 8 characters drawn from a 20-character alphabet, which yields 20⁸ or about 2.56×10¹⁰ combinations, and it expires after 10 minutes.

The gateway applies per-IP rate limits on the device-grant endpoints, configurable via [`rate_limits`](/docs/en/claude-apps-gateway-config#http-tuning). [Large rollouts](#large-rollouts) shows how to size them. The limits apply only to the sign-in flow, not to inference.
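
To estimate what a given limit buys, you can compute the chance that one IP address guesses a live code within the 10-minute lifetime. This sketch assumes independent, uniform guesses. The rate of 10 guesses per minute and the 50 pending codes are hypothetical, not gateway defaults.

```python
import math

CODE_SPACE = 20**8  # 25,600,000,000 possible user codes
LIFETIME_MIN = 10


def hit_probability(guesses: int, live_codes: int) -> float:
    """Hypothetical helper: 1 - (1 - live_codes / CODE_SPACE) ** guesses."""
    # log1p and expm1 keep precision when the per-guess chance is tiny.
    return -math.expm1(guesses * math.log1p(-live_codes / CODE_SPACE))


guesses_per_min = 10  # hypothetical per-IP limit
pending_codes = 50    # hypothetical number of sign-ins in progress

p = hit_probability(guesses_per_min * LIFETIME_MIN, pending_codes)
print(f"{p:.1e}")  # 2.0e-07
```

The chance grows roughly in proportion to the limit, so raise `rate_limits` only as far as your shared addresses need.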

### Compliance posture

* **Data residency**: [Data flow](#data-flow) shows where each kind of data goes. When the Anthropic API is a configured upstream, your existing data-handling agreement applies to the inference path.
* **Host-process traffic**: the host process is the Claude Code CLI. `claude gateway` runs under the same third-party rules as Amazon Bedrock and Google Cloud's Agent Platform deployments and doesn't send telemetry to Anthropic. Before v2.1.227, the host process sent:
  * **Startup telemetry**, such as product version and platform. Setting `CLAUDE_CODE_DISABLE_NONESSENTIAL_TRAFFIC=1` in the container environment turned it off.
  * **One `HEAD` request at boot**, with no body or credentials, to `/api/hello` on `https://api.anthropic.com`, or on `ANTHROPIC_BASE_URL` when the environment set it. The host process skipped this request when the environment set a proxy variable such as `HTTPS_PROXY` or an mTLS client certificate. It ignored the response, so blocking the request at the egress firewall didn't affect the gateway.
* **Client analytics**: the CLI disables its own usage analytics and error reporting while signed in to a gateway. Before the first sign-in, the CLI still sends startup events to Anthropic, including on machines whose managed settings force gateway sign-in. To keep those off too, deliver [`DISABLE_TELEMETRY`](/docs/en/managed-settings#turn-telemetry-off-for-your-organization) in the same [client-side managed settings](/docs/en/claude-apps-gateway-config#client-side-managed-settings) that force gateway sign-in.
* **Error reporting**: the CLI turns error reporting off whenever its model requests go to any endpoint other than Anthropic's first-party API, such as Amazon Bedrock or a custom `ANTHROPIC_BASE_URL`.
* **Client machines**: developers' CLIs still send WebFetch hostname checks and version checks to Anthropic unless `CLAUDE_CODE_DISABLE_NONESSENTIAL_TRAFFIC=1` and `skipWebFetchPreflight: true` are set. [Plugin marketplace requests](#plugin-marketplace-requests) have their own off switches. See [data usage](/docs/en/data-usage).
* **Survey ratings**: while signed in to a gateway, the CLI disables the Anthropic-bound rating upload together with the analytics streams, so it doesn't send ratings to Anthropic.
* **Transcript sharing**: choosing Yes on a survey's transcript-share prompt writes a local file under `~/.claude/feedback-bundles/` instead of uploading to Anthropic.
* **Client updates**: update checks are separate from gateway traffic. Pin versions through your own distribution. To block the CLI's updates, set the [`DISABLE_UPDATES`](/docs/en/setup#disable-auto-updates) variable to `1`.
* **TLS**: serve `public_url` over HTTPS in production, either from the gateway's own listener via `listen.tls` or from a TLS-terminating ingress in front of plain-HTTP replicas, with `listen.public_url` set in both cases. The gateway doesn't refuse plain HTTP. The IdP must serve HTTPS in production. For the database connection, see [Postgres](#postgres). Set `Strict-Transport-Security` at your ingress.
* **Vulnerability disclosure**: follow [Reporting security issues](/docs/en/security#reporting-security-issues).
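
The client-side switches in this list can be gathered into one managed settings file. This minimal sketch prints that JSON. It assumes the variables go in the `env` block as strings, that `DISABLE_TELEMETRY` takes `"1"`, and that `skipWebFetchPreflight` is a top-level key, so check each one against its linked page.

```python
import json

managed_settings = {
    "forceLoginMethod": "gateway",
    "skipWebFetchPreflight": True,  # assumption: top-level key
    "env": {  # assumption: variables are delivered here as strings
        "DISABLE_TELEMETRY": "1",  # startup events before the first sign-in
        "CLAUDE_CODE_DISABLE_NONESSENTIAL_TRAFFIC": "1",
        "DISABLE_UPDATES": "1",  # versions come from your own distribution
    },
}

rendered = json.dumps(managed_settings, indent=2)
print(rendered)
```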

### Plugin marketplace requests

Claude Code fetches plugin marketplaces directly from each developer's machine, not through the gateway. [Network access requirements](/docs/en/network-config#network-access-requirements) lists the hosts.

The first time a developer starts an interactive terminal session, Claude Code registers the official marketplace, `claude-plugins-official`. It downloads the catalog from `downloads.claude.ai` and, if that fails, clones it from `github.com`. [Which marketplaces and plugins auto-update](/docs/en/plugins/loading#which-marketplaces-and-plugins-auto-update) covers later refreshes.

`CLAUDE_CODE_DISABLE_NONESSENTIAL_TRAFFIC=1` doesn't stop the first registration. Either of these managed settings does:

* **A marketplace list**: a [`strictKnownMarketplaces`](/docs/en/plugins/org#allowlist-with-strictknownmarketplaces) allowlist that leaves the marketplace out, or a [`blockedMarketplaces`](/docs/en/plugins/org#blocklist-with-blockedmarketplaces) entry that names it
* **An environment variable**: `CLAUDE_CODE_DISABLE_OFFICIAL_MARKETPLACE_AUTOINSTALL` set to `"1"` in the managed [`env` block](/docs/en/plugins/org#turn-updates-off-for-the-whole-fleet)

The first registration can run before the developer signs in to the gateway, when no gateway policy has arrived. To cover that first start, deliver your choice in [client-side managed settings](/docs/en/claude-apps-gateway-config#client-side-managed-settings) as well as in the gateway policy's [`cli` or `code` block](/docs/en/claude-apps-gateway-config#what-goes-in-cli).
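
If you generate both sources from a script, you can apply the environment variable to each so they don't drift apart. This is a minimal sketch, assuming the policy's `cli` block takes an `env` key shaped like the one in managed settings. The helper and the starting values are hypothetical.

```python
import copy

VAR = "CLAUDE_CODE_DISABLE_OFFICIAL_MARKETPLACE_AUTOINSTALL"


def block_official_autoinstall(settings: dict) -> dict:
    """Hypothetical helper: return a copy with the variable set, keeping other env entries."""
    updated = copy.deepcopy(settings)
    updated.setdefault("env", {})[VAR] = "1"
    return updated


# Covers the first start, before any gateway policy has arrived.
client_side = block_official_autoinstall({"forceLoginMethod": "gateway"})
# Assumption: the policy's cli block accepts env in the same shape.
policy_cli = block_official_autoinstall({"env": {"DISABLE_UPDATES": "1"}})

print(client_side["env"][VAR], policy_cli["env"][VAR])  # 1 1
```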

## Troubleshooting

For questions and feedback, use [Claude Code support](https://support.claude.com/en/collections/14445694-claude-code), or open an issue on the [Claude Code GitHub repository](https://github.com/anthropics/claude-code/issues). You can also contact your Anthropic account team. When reporting a problem, include:

* **Gateway issue**: the gateway's stderr for the relevant window, your `gateway.yaml` with secrets redacted, the gateway version (shown on the landing page at `/` and in the `x-cc-gateway-version` response header on `/managed/settings`), and what changed recently
* **Login issue**: the debug file and the gateway's audit log for the same window. To create the file, the developer runs `claude --debug-file ./claude-debug.txt` and reproduces the problem.
* **Inference issue**: the model requested, the upstreams configured, and the gateway's audit log for the request

The gateway's stderr includes the audit event stream, the audit log records developer identities, and the debug file records hook and MCP server output from the developer's machine. Review and redact these before posting to a public issue.
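
A first redaction pass over `gateway.yaml` can be scripted. This sketch assumes secrets sit on one line, either under a key whose name contains `secret`, `password`, `token`, or `key`, or inside a URL. The patterns, helper, and sample values are hypothetical.

```python
import re

# Assumption: secret-bearing keys contain one of these words.
SECRET_KEY = re.compile(
    r"^(\s*-?\s*[\w.]*(?:secret|password|token|key)[\w.]*\s*:\s*)\S.*$",
    re.IGNORECASE,
)
# Matches the password in scheme://user:password@host.
URL_PASSWORD = re.compile(r"(://[^:/@\s]+:)[^@\s]+(@)")


def redact(text: str) -> str:
    """Hypothetical helper: mask single-line secrets in YAML text."""
    lines = []
    for line in text.splitlines():
        line = URL_PASSWORD.sub(r"\1REDACTED\2", line)
        lines.append(SECRET_KEY.sub(r"\1REDACTED", line))
    return "\n".join(lines)


# Hypothetical values.
sample = """store:
  postgres_url: postgres://gateway:hunter2@db.example/gateway
  password: hunter2
  max_connections: 5"""

print(redact(sample))
```

The pass misses multi-line values such as PEM keys, and it leaves email addresses and host names in place, so read the result before you post it.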

### Login and startup errors

Developers see these errors when they start or use Claude Code or Claude Desktop, or run `/login`:

| Symptom | Cause | Fix |
| - | - | - |
| A developer's `/login` shows the standard account picker instead of the **Cloud gateway** screen | `forceLoginMethod` or `forceLoginGatewayUrl` isn't set in managed settings on that machine | Deploy the [managed settings file](/docs/en/claude-apps-gateway#set-the-gateway-url) to the device |
| A developer's requests fail with `Not signed in to the Cloud gateway — run /login.` | The machine's managed settings set `forceLoginMethod: "gateway"` or `forceLoginGatewayUrl`, and the session has no gateway sign-in. A leftover claude.ai login doesn't satisfy the requirement. | Have the developer run `/login` and complete the gateway sign-in. See also [Administrator policy requires a Cloud gateway sign-in](/docs/en/errors#administrator-policy-requires-a-cloud-gateway-sign-in). |
| Claude Desktop reports that its bootstrap configuration couldn't be fetched | `/user/bootstrap` returned 404. The policy matching the user doesn't carry a `desktop` key, or no policy matched. | Add a `desktop` block to the policy that matches the user, or to the `match: {}` base layer; an empty `desktop: {}` suffices. See [Claude Desktop overlay](/docs/en/claude-apps-gateway-config#claude-desktop-overlay). |
| Startup shows `Gateway login is configured in managed settings, but this Claude Code build does not include Cloud gateway support.` | The installed Claude Code build predates gateway support | Have the developer update Claude Code to a release that includes Cloud gateway support |
| Startup exits with `Administrator policy requires a Cloud gateway sign-in on this machine` | The developer's environment sets `ANTHROPIC_API_KEY` or `ANTHROPIC_AUTH_TOKEN`, their settings configure an [`apiKeyHelper`](/docs/en/settings-reference#apikeyhelper), or an API key from an earlier Claude Console login is still saved | Have the developer clear each that applies: unset the variable, remove the `apiKeyHelper` entry, or run `claude auth logout` to remove the saved key. A session that selects a cloud provider with `CLAUDE_CODE_USE_*` then starts with no sign-in; otherwise, have them start `claude` and sign in with `/login`. See also [Administrator policy requires a Cloud gateway sign-in](/docs/en/errors#administrator-policy-requires-a-cloud-gateway-sign-in). |
| Startup or `/login` reports `Claude Code may not be enabled for your organization` after a 403 on the managed settings load | The gateway, or something in front of it, answered the `/managed/settings` request with 403. The gateway's own settings route never answers 403. The status comes from the [`access_control`](/docs/en/claude-apps-gateway-config#http-tuning) IP checks or from a proxy or WAF in front of the gateway. The audit log records an IP-check denial as `access.denied` with the reason. The developer stays signed in. | Check the audit log for `access.denied` at the time of the failure and fix the `access_control` lists or the front end, then have the developer start `claude` again |
| CLI `/login`: `The gateway is limiting sign-in attempts right now`, or `Request failed with status code 429` on older versions. The `/device` page may show `Too many attempts` to developers who haven't tried before | The per-IP sign-in rate limit was reached. Either `listen.trusted_proxies` doesn't cover the load balancer, so every developer shares its address, or many developers share a NAT or VPN egress address. Audit events with `result: rate_limited` repeat one or a few `client_ip` values. | If the load balancer [belongs in `listen.trusted_proxies`](/docs/en/claude-apps-gateway-config#listen), add it there first. Then raise `rate_limits` if developers still share addresses. See [Large rollouts](#large-rollouts). |
| CLI `/login`: `Gateway hosts must be on your organization's private network; <host> resolves to the public (or unrecognized) address <ip>` | The gateway hostname resolves to at least one public IP address. Claude Code checks each resolved address and requires every one to be private. A common cause is a dual-stack name where one family resolves to a public address, including AWS internal dual-stack load balancers, which return public-range AAAA addresses. | Have the gateway name resolve only to private addresses on developer machines. For a dual-stack name, drop the public-range record or serve a separate internal-only DNS name. See the [private-network prerequisite](/docs/en/claude-apps-gateway#prerequisites). If the address is public space your organization owns and uses internally, [declare that block](/docs/en/claude-apps-gateway#allow-a-gateway-on-public-address-space-you-own) instead. |
| CLI `/login`: `Gateway login would go through proxy <proxy>, which is not on a private network` | An `HTTPS_PROXY` or `HTTP_PROXY` applies to the gateway host and the proxy's hostname resolves to a public address. A proxy whose host resolves only to private addresses is allowed and doesn't trigger this error | Add the gateway host to `NO_PROXY` on the developer's machine so the connection is direct, or use a proxy whose hostname resolves to private addresses. The message names the exact `NO_PROXY` entry to add |
| CLI `/login`: `Claude Code only signs in to <host> from inside its declared network <block> (managed settings), and this machine is connecting from <ip>, outside it` | The developer's machine reached the gateway from outside the block declared in [`gatewayInternalNetworks`](/docs/en/claude-apps-gateway#allow-a-gateway-on-public-address-space-you-own): a VPN address pool, a container or WSL2 NAT segment, or a network that isn't yours | Have the developer run `/login` from the host OS on your network. If the address shown is also your organization's own public space, replace the gateway's entry with a block that covers both, up to `/8`. If no block covers both, see [Choose an address for the gateway](#choose-an-address-for-the-gateway) |
| CLI `/login`: `Every address for gateway host <host> must be inside its declared network <block>, and it also resolves to <ip>` | The gateway's name resolves to an address outside the block declared in [`gatewayInternalNetworks`](/docs/en/claude-apps-gateway#allow-a-gateway-on-public-address-space-you-own): a second site, or an IPv6 record on a dual-stack name. Under a declared block, every record must be inside that one IPv4 block, so private and IPv6 addresses outside it fail too | Publish only records inside the block for the gateway name on developer machines, or serve a separate internal-only name |
| CLI `/login`: `<host> is on the declared network <block>, which Claude Code checks over a direct connection, not through an HTTP proxy` | An `HTTPS_PROXY` or `HTTP_PROXY` applies to a gateway on a declared block | On the developer's machine, add the `NO_PROXY` entry the message names |
| CLI `/login`: a message starting `gatewayInternalNetworks in managed settings` | The value breaks one of the [validation rules](/docs/en/claude-apps-gateway#allow-a-gateway-on-public-address-space-you-own), and the message names which. Until you fix it, Claude Code refuses new gateway sign-ins on the machine | In the managed settings source you deploy, correct the entry the message names, then rerun `/login` |
| CLI `/login`: `Could not resolve the configured HTTP proxy` | The hostname in `HTTPS_PROXY` or `HTTP_PROXY` doesn't resolve from the developer's machine, typically because it isn't connected to the corporate network | Have the developer connect to your network or VPN and retry, or fix the proxy URL |
| CLI `/login`: `Could not resolve gateway host <host>` | The machine can't resolve the gateway's internal DNS name, typically because it isn't on the corporate network | Have the developer connect to your network or VPN, then retry `/login` |
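
For the address errors in this table, it helps to list which of the gateway's records fall outside the allowed ranges, as seen from a developer's machine. This sketch approximates the check. Its private set holds the IPv4 ranges where `/login` accepts a gateway, plus the IPv6 ranges that the gateway configuration reference lists as private. The helpers and sample addresses are hypothetical.

```python
import socket
from ipaddress import ip_address, ip_network
from typing import Optional

# Private IPv4 space that /login accepts, plus IPv6 loopback and unique local ranges.
PRIVATE = [
    ip_network(net)
    for net in (
        "10.0.0.0/8",
        "172.16.0.0/12",
        "192.168.0.0/16",
        "127.0.0.0/8",
        "169.254.0.0/16",
        "100.64.0.0/10",
        "::1/128",
        "fc00::/7",
    )
]


def resolve(host: str) -> list[str]:
    """Hypothetical helper: every address this machine resolves for the host."""
    infos = socket.getaddrinfo(host, 443, type=socket.SOCK_STREAM)
    return sorted({info[4][0] for info in infos})


def offending(addrs: list[str], declared_block: Optional[str] = None) -> list[str]:
    """Hypothetical helper: addresses outside the allowed ranges."""
    # For a gateway on a declared block, every record must be inside that block.
    allowed = [ip_network(declared_block)] if declared_block else PRIVATE
    return [a for a in addrs if not any(ip_address(a) in net for net in allowed)]


# A dual-stack name with a non-private AAAA record (documentation addresses).
print(offending(["10.1.2.3", "2001:db8::10"]))  # ['2001:db8::10']
# A private record fails too when the gateway is on a declared block.
print(offending(["203.0.113.7", "10.1.2.3"], "203.0.113.0/24"))  # ['10.1.2.3']
```

To check a real gateway, pass `resolve("<gateway>")` as the first argument.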

If a developer sees `couldn't load your organization's managed settings` after a gateway sign-in, Claude Code names the reason, restarts in place, and resumes the conversation. If it can't restart, for example in a background session, it ends the session and keeps the sign-in.

### Boot and database errors

These errors appear when the gateway starts or connects to Postgres:

| Symptom | Cause | Fix |
| - | - | - |
| Boot exits with a config validation error naming `store.postgres_url` | No Postgres configured | Set `store.postgres_url`. For local development, use a throwaway container: `docker run --rm -p 127.0.0.1:5432:5432 -e POSTGRES_HOST_AUTH_METHOD=trust postgres`. |
| Boot exits: `store.postgres_url in <path> is not a URL the gateway can read`, or before v2.1.290 a bare `Invalid URL` or `URI error` | The URL can't be parsed, for example because it lists more than one host or its password has an unencoded `/`, `?`, `#`, or `%` | Name [one host](#postgres), and move the password into [`store.password`](/docs/en/claude-apps-gateway-config#store) |
| Boot exits: `requires the native binary` | Running under Node instead of the native binary | Install Claude Code with one of the [standalone install methods](/docs/en/setup) |
| Boot exits with an OIDC discovery error after `config.load` | `oidc.issuer` unreachable, or TLS chain not trusted | Check the issuer is reachable from the pod and serves `/.well-known/openid-configuration`. Set `ca_cert_pem` for private PKI. If the pod reaches the IdP only through a forward proxy, set [`oidc.use_proxy: true`](/docs/en/claude-apps-gateway-config#idp-requests-through-a-forward-proxy); on versions before v2.1.227, give the pod a direct route to each of the IdP's endpoints instead. If the pod also can't resolve the IdP's hostname, or the proxy refuses `CONNECT` to an IP address, see [Proxy-only egress](/docs/en/claude-apps-gateway-config#proxy-only-egress), which requires v2.1.277 or later. |
| After you upgrade the gateway to v2.1.354 or later, it exits at startup with one of these errors: `Client network socket disconnected before secure TLS connection was established`, `outgoing request timed out after 3500ms`, or `SSLV3_ALERT_ILLEGAL_PARAMETER` | The gateway opens TLS connections with a P-384 key exchange in place of X25519, and a server or proxy closes or ignores them | To go back to X25519, add `CLAUDE_GATEWAY_KEY_EXCHANGES=X25519MLKEM768:X25519:P-256:P-384:MLKEM1024` to the gateway's [environment variables](/docs/en/env-vars) |
| Boot exits with a Postgres permission error | The database role lacks DDL rights on its schema | Grant the role `CREATE` on the gateway's schema. If the error is `must be owner of table`, also make the role the owner of [the gateway's tables](#postgres). |
| Log: `remaining connection slots are reserved` or `sorry, too many clients already`, from PostgreSQL. It shows in running replicas' `postgres connection closed` warnings, or in a new replica's boot log. | The replicas ask for more connections than the database has left for the gateway, and PostgreSQL refuses the extra ones | Make the total fit, as [Size the connection pool](#size-the-connection-pool) describes |
| Log: `could not connect to Postgres at boot, attempt 1 of 3`, with a reason other than `remaining connection slots are reserved` | The database wasn't reachable yet when the gateway started, for example on a cold instance whose network is still coming up | If the gateway then finishes booting, no action is needed. If it exits with `could not connect to Postgres`, check `store.postgres_url`, including that it names one host, and the network path to the database. If the attempts time out rather than being refused, raise [`store.connect_timeout_seconds`](/docs/en/claude-apps-gateway-config#store) to give each one longer. |
| Log: `Postgres <version> is below the supported floor` | The database runs a PostgreSQL version older than your gateway version supports. The gateway keeps running. | Upgrade the database. On PostgreSQL 11, 12, or 13, you can instead upgrade the gateway to meet the [PostgreSQL requirement](/docs/en/claude-apps-gateway#prerequisites). |
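
For a Postgres permission error, this minimal sketch prints SQL that grants `CREATE` and transfers table ownership, for a database administrator to review and run. The table names come from [Postgres](#postgres). The schema name, role name, and helpers are hypothetical.

```python
TABLES = [
    "kv", "spend", "spend_limits", "admin_audit", "principal_emails",
    "principal_groups", "pooled_spend", "_migrations",
]


def quote_ident(name: str) -> str:
    """Hypothetical helper: quote a PostgreSQL identifier."""
    return '"' + name.replace('"', '""') + '"'


def permission_sql(schema: str, role: str) -> list[str]:
    """Hypothetical helper: statements for the CREATE grant and table ownership."""
    s, r = quote_ident(schema), quote_ident(role)
    statements = [f"GRANT CREATE ON SCHEMA {s} TO {r};"]
    # IF EXISTS skips tables that an older gateway version hasn't created.
    statements += [
        f"ALTER TABLE IF EXISTS {s}.{quote_ident(table)} OWNER TO {r};"
        for table in TABLES
    ]
    return statements


# Hypothetical schema and role names.
print("\n".join(permission_sql("gateway", "gateway_app")))
```

The `ALTER TABLE` statements apply only when the error is `must be owner of table`.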

### Sign-in callback and session errors

These errors appear after a developer signs in at the IdP:

| Symptom | Cause | Fix |
| - | - | - |
| `/oauth/callback` shows "Sign-in could not be completed" and the terminal shows `Sign-in was denied in the browser.` | The gateway refused the sign-in during the callback | Read the reason after `token exchange failed` in the gateway log or in the `session.mint` audit event. For `user is not a member of an allowed group`, add the developer to a group in [`oidc.allowed_groups`](/docs/en/claude-apps-gateway-config#oidc). For other reasons, see the next rows. |
| `/oauth/callback` shows "Sign-in could not be completed" | Email domain rejected, id_token validation failed, or `email_verified` is explicitly `false`, which the gateway always rejects with no override | Check `allowed_email_domains` and that the IdP returns a verified `email` claim. For `email_verified: false`, fix the IdP-side verification. If your IdP emits email under a different claim name, set `oidc.email_claim`. |
| Log: `token exchange failed request_id=<id>: id_token missing email claim` | The IdP isn't including `email` in the id_token by default. This rejection fires only when `allowed_email_domains` is set; without it, a missing email mints a session with no email | Configure the IdP to emit `email` in the id_token. Okta: add `email` to a custom authorization server's ID-token claims. Entra: add `email` as an optional claim on the app registration. PingFederate: enable an OpenID Connect Policy that emits `email`. If the IdP serves `email` from the userinfo endpoint but won't include it in the id_token, such as the Okta org authorization server, set `oidc.userinfo_fallback: true`. |
| Log: `refresh failed request_id=<id>: invalid_token (…) (at userinfo_no_id_token, …)`, and developers see `Cloud gateway session expired` every `session.ttl_hours` | The IdP accepted the refresh token but returned no id_token with it, so the gateway asked the IdP's userinfo endpoint for the user's claims. The IdP rejected the refreshed access token there. The gateway answers `temporarily_unavailable`, so Claude Code keeps the refresh token but can't renew the session. Gateway versions before v2.1.260 log the same line without the `(at …)` detail. | Set [`oidc.scope_on_refresh: true`](/docs/en/claude-apps-gateway-config#oidc), available in gateway v2.1.260 or later, so the refresh request asks for `openid` again. Some IdPs, such as Okta, return an id_token on refresh only when asked. On PingFederate, enable **Return ID Token On Refresh Grant** under **Applications > OAuth > OpenID Connect Policy Management** instead. The key doesn't change PingFederate's behavior. For other IdPs that still omit it, check whether the userinfo endpoint accepts access tokens issued by a refresh. As a stopgap, raise [`session.ttl_hours`](/docs/en/claude-apps-gateway-config#session). See [Identity provider setup](#identity-provider-setup) for the deprovisioning tradeoff. |
| Log: `ANTHROPIC_BEDROCK_BASE_URL is set in the gateway's environment, but the gateway does not read it`, or the same for `ANTHROPIC_VERTEX_BASE_URL` or `ANTHROPIC_FOUNDRY_BASE_URL` | Model requests to that provider's upstreams with no [`base_url`](/docs/en/claude-apps-gateway-config#upstreams) go to its default endpoint | To use the variable's URL, copy it into the `base_url` key of each upstream that the warning names. Otherwise, remove the variable. |
| A developer signs in, then every request from that session fails with a `431` error | The session token in every request's `Authorization` header lists the developer's IdP groups, so for a developer in many groups the headers can total more than the gateway accepts | See [Request headers too large after sign-in](#request-headers-too-large-after-sign-in) for which limit applies and what to change |
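
This `gateway.yaml` fragment is a minimal sketch of the configuration fixes in the table above: the two `oidc` keys for missing claims and failed refreshes, and a `base_url` copied from an environment variable the gateway doesn't read. The `upstreams` list layout, the `bedrock` provider value, and the URL are assumptions, and the other keys these blocks need are omitted. Check the [Configuration reference](/docs/en/claude-apps-gateway-config) before you copy it.

```yaml theme={null}
oidc:
  # Use the userinfo endpoint for claims, such as email, that the id_token omits.
  userinfo_fallback: true
  # Ask for openid again on refresh (gateway v2.1.260 or later).
  # This key doesn't change PingFederate's behavior.
  scope_on_refresh: true

upstreams:
  # Assumption: "bedrock" as the provider value for Amazon Bedrock.
  - provider: bedrock
    # Hypothetical URL, copied from ANTHROPIC_BEDROCK_BASE_URL.
    base_url: https://bedrock-proxy.example.internal
```

Set only the keys that match the symptom you see.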

### Scope, browser, and redirect errors

These errors come from OIDC scopes, the browser, or the redirect back to the gateway:

| Symptom | Cause | Fix |
| - | - | - |
| IdP error: unknown or unsupported scope | The IdP rejects scopes it doesn't recognize | Set `oidc.scopes` to exactly the list your IdP accepts; it must include `openid`. The default is `openid profile email offline_access`. |
| Sessions don't silently renew after setting `oidc.scopes` | The override omits `offline_access` | Add `offline_access` back if your IdP supports it |
| Browser shows "This request came from another site and was blocked" | The gateway blocked a cross-site form POST as CSRF protection. This is expected for embedded or proxied pages. | Open the verification link directly |
| Chrome blocks the Approve button with "Refused to send form data … violates … Content Security Policy directive: form-action", but the same page works in Safari or Firefox | Chrome enforces `form-action` against the entire redirect chain. Your IdP redirects onward to a second host that isn't allowlisted. | Add each additional origin in the redirect chain to `oidc.form_action_origins`. Open Chrome DevTools → Console on the Approve page to see which origin was blocked. |
| Sign-in completes at the IdP but the callback fails, with a CSP error in Chrome or "this sign-in link has expired" in Safari | The IdP returned the code via `response_mode=form_post`, which auto-submits it cross-origin via POST to `/oauth/callback` | Make sure your IdP honors `response_mode=query`, which the gateway requests |
| Login works locally but fails behind an Application Load Balancer (ALB) | `listen.public_url` still names the local or inner `http://` origin, so the IdP gets the wrong `redirect_uri` | Set `listen.public_url` to the external `https://` origin and register `<public_url>/oauth/callback` with the IdP |
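
The scope, `form-action`, and `public_url` fixes above can be sketched together as one `gateway.yaml` fragment. Both hostnames are hypothetical, and the YAML list form for `scopes` and `form_action_origins` is an assumption.

```yaml theme={null}
listen:
  # Hypothetical external origin. Register
  # https://gateway.example.internal/oauth/callback with the IdP.
  public_url: https://gateway.example.internal

oidc:
  # Must include openid. Keep offline_access so sessions renew silently.
  # Assumption: scopes are written as a YAML list.
  scopes:
    - openid
    - profile
    - email
    - offline_access
  # Hypothetical second host in the IdP's redirect chain,
  # as reported in the Chrome DevTools console.
  form_action_origins:
    - https://sso.example.com
```

If your IdP rejects a scope, remove only that entry from the list.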

### Inference and telemetry errors

These errors affect requests from signed-in developers:

| Symptom | Cause | Fix |
| - | - | - |
| Every Amazon Bedrock request returns 502; log shows `Could not load credentials from any providers` | On EC2, IMDSv2's default hop limit of 1 blocks the instance-metadata request from inside the container | Raise the hop limit with `aws ec2 modify-instance-metadata-options --instance-id <id> --http-put-response-hop-limit 2`, or set it in the launch template. The change applies to every container on the instance, so prefer ECS task roles where available, or apply it on a dedicated gateway instance. |
| Log: a warning that contains `upstream <name>: Google issued an access token that expires in <N>s`, on an upstream whose Google credentials file has type `external_account` | Requests succeed until that access token expires. After that they fail unless the token that `credential_source` points to was renewed first. | If a process writes that token to a file, have it write a new one more than five minutes before the old one expires |
| After you upgrade the gateway to v2.1.354 or later, requests fail or hang. The log shows `all upstreams failed`, for example after `ECONNRESET: The socket connection was closed unexpectedly` or `EPROTO: The TLS handshake failed` | The gateway opens TLS connections with a P-384 key exchange in place of X25519, and an upstream or proxy closes or ignores them | To go back to X25519, add `CLAUDE_GATEWAY_KEY_EXCHANGES=X25519MLKEM768:X25519:P-256:P-384:MLKEM1024` to the gateway's [environment variables](/docs/en/env-vars) |
| At peak load, responses are slow to start or appear to hang, or fail with a 502 `all upstreams failed` while the upstream is healthy | A replica has more client requests open than it can send upstream at once, so the extra requests wait inside the gateway. The log shows a warning that contains `client requests are open`. | Add replicas, or raise the limit on each replica. See [Concurrent upstream requests](#concurrent-upstream-requests). |
| On an upstream other than `provider: anthropic`, a turn with a long thinking pause fails. The proxy in front of the gateway logs one or two requests, each open for about 12.5 minutes, then a run of `504` errors | Claude Code ended a stream that had delivered its first response event and then carried only keepalive pings | Raise `CLAUDE_STREAM_IDLE_TIMEOUT_MS` for your developers. See [Long thinking ends in proxy timeouts](#long-thinking-ends-in-proxy-timeouts). |
| On `provider: anthropic`, a turn with a long thinking pause fails. The proxy logs one or two requests, each open for about 20 minutes, then `502` or `504` errors | Claude Code ended a stream that had delivered its first response event and then carried only keepalive pings. It re-sent the request without streaming, and each of those replies takes longer than the gateway's `timeouts.upstream_ttfb_ms` wait or the proxy's timeout. | Raise `CLAUDE_STREAM_IDLE_TIMEOUT_MS` for your developers. See [Long thinking on an Anthropic API upstream](#long-thinking-on-an-anthropic-api-upstream). |
| A developer's requests fail with `API Error: 400 you aren't in a group that can use this gateway. Ask your administrator to add you to one` | Every upstream has a [`groups` list](/docs/en/claude-apps-gateway-config#what-happens-when-a-developer-is-in-no-listed-group), and the developer's session carries none of the listed groups. | Add the developer to a listed group in your IdP, or list an upstream with no `groups` last to serve everyone else. The gateway reads groups again at the developer's next token refresh. If the IdP omitted groups and its userinfo endpoint returns them, set [`oidc.userinfo_fallback: true`](/docs/en/claude-apps-gateway-config#oidc). |
| A `400` that starts with a field path, such as `tools.0.model:`, and contains `is not in your role's availableModels allowlist`, `is blocked by your role's deniedModels denylist`, `is not in the operator's model allowlist`, or `refused by this gateway:` | The gateway refused that field's model or value | To allow the model, edit the list the message names in the [`managed`](/docs/en/claude-apps-gateway-config#managed) policy that sets the developer's list. For `deniedModels`, edit every policy that applies. For the operator's allowlist, edit [`models`](/docs/en/claude-apps-gateway-config#models). For `refused by this gateway:`, have the developer fix the request field at that path. |
| Audit log shows `auth.denied` with `reason: invalid_token` on `/v1/logs` or `/v1/metrics` | You set [`otelHeadersHelper`](/docs/en/settings-reference#otelheadershelper) in a machine's managed settings. In a Claude Desktop session on that machine, Claude Code sends the `Authorization` header from the helper to the gateway's telemetry relay in place of the session token. With a Claude Code version before v2.1.307 bundled in Desktop, an `Authorization` header in `OTEL_EXPORTER_OTLP_HEADERS` or a per-signal form in those settings causes the same denial. | Remove the helper from those settings. For a bundled version before v2.1.307, remove the variable. |
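
Three of these fixes can be sketched as configuration. The first sets the IMDSv2 hop limit in a launch template, assuming you manage the instance with AWS CloudFormation. The resource name is hypothetical, and the other launch template properties are omitted.

```yaml theme={null}
Resources:
  GatewayLaunchTemplate: # Hypothetical resource name
    Type: AWS::EC2::LaunchTemplate
    Properties:
      LaunchTemplateData:
        MetadataOptions:
          HttpEndpoint: enabled
          HttpTokens: required # IMDSv2 only
          # One extra hop so the response reaches the container.
          HttpPutResponseHopLimit: 2
```

The second restores the X25519 key exchange, assuming the gateway runs as a Kubernetes Deployment with a container hypothetically named `gateway`. Only the relevant part of the manifest is shown.

```yaml theme={null}
spec:
  template:
    spec:
      containers:
        - name: gateway # Hypothetical container name
          env:
            - name: CLAUDE_GATEWAY_KEY_EXCHANGES
              value: "X25519MLKEM768:X25519:P-256:P-384:MLKEM1024"
```

The third lists an upstream with no `groups` last in `gateway.yaml`, so developers in no listed group are still served. The group name is hypothetical, and the credentials the first upstream needs are omitted.

```yaml theme={null}
upstreams:
  # Serves only members of the hypothetical group ml-research.
  - provider: anthropic
    groups:
      - ml-research
  # No groups key, listed last: serves everyone else.
  - provider: bedrock
    region: us-east-1
    auth: {} # empty: AWS default credential chain
```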

### Certificate errors

These errors concern the TLS certificate Claude Code receives when it connects to the gateway:

| Symptom | Cause | Fix |
| - | - | - |
| Developer sees the trust prompt repeatedly | The TLS certificate changes per replica or per request | Use a stable certificate at the ingress, or terminate TLS once and run replicas over plain HTTP internally |
| CLI `/login`: "Could not verify the gateway's TLS certificate" or `SELF_SIGNED_CERT_IN_CHAIN` | The gateway's TLS chain is signed by a private CA that isn't in the CLI host's trust store | Claude Code reads the OS trust store by default on the native binary and on Node 22.15 or later; [`CLAUDE_CODE_CERT_STORE`](/docs/en/network-config#ca-certificate-store) controls this behavior. If the CA is installed in the OS trust store, make sure developers are on a current runtime. Otherwise, set `NODE_EXTRA_CA_CERTS` to the path of the CA certificate PEM file before launching Claude Code. The first-connect fingerprint prompt still applies. |
| CLI `/login` completes the browser sign-in, then the session ends with `Cloud gateway sign-in was not completed` and a TLS certificate mismatch | On the first request after sign-in, the gateway presented a certificate that doesn't match the fingerprint Claude Code pinned, so Claude Code kept no gateway credential. The usual causes are replicas behind one address that serve different certificates, or something on the network path that intercepts TLS. | Serve one certificate for the hostname, for example by terminating TLS once at the ingress, then have the developer run `/login` again. If that certificate differs from the pinned one, Claude Code shows the [trust prompt](/docs/en/claude-apps-gateway#connect-developers) again with a warning that the certificate changed. |
| CLI `/login` stops with `The gateway's TLS certificate changed during sign-in: it no longer matches the one you trusted` | A sign-in request reached a server whose certificate doesn't match the one the developer accepted when `/login` started. Possible causes are replicas behind one address that serve different certificates, TLS interception on the path, or a certificate rotation while the sign-in was in progress. | Serve one certificate for the hostname, then have the developer start the sign-in again and review the new certificate at the [trust prompt](/docs/en/claude-apps-gateway#connect-developers). |
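
Several of these fixes come down to serving one certificate for the hostname. This is a minimal sketch of terminating TLS once at a Kubernetes Ingress, assuming your ingress controller reads its certificate from a TLS Secret. The names, hostname, ingress class, and port are all hypothetical.

```yaml theme={null}
apiVersion: networking.k8s.io/v1
kind: Ingress
metadata:
  name: claude-gateway # Hypothetical name
spec:
  # Hypothetical class for an internal-only load balancer.
  ingressClassName: internal
  tls:
    - hosts:
        - gateway.example.internal # Hypothetical hostname
      # One certificate for every client connection.
      secretName: claude-gateway-tls
  rules:
    - host: gateway.example.internal
      http:
        paths:
          - path: /
            pathType: Prefix
            backend:
              service:
                name: claude-gateway # Replicas serve plain HTTP
                port:
                  number: 8080 # Assumed port; match your Service
```

Because the replicas never present a certificate to clients, adding or replacing a replica doesn't change the fingerprint Claude Code pinned.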

### Request headers too large after sign-in

A developer's requests can fail with a `431` error after sign-in when the developer belongs to many IdP groups.

The gateway answers `431` when a request's headers total more than 256 KiB, or more than [`limits.max_request_header_bytes`](/docs/en/claude-apps-gateway-config#http-tuning) if you set it. It writes no log line or audit event for these requests. Gateway versions before v2.1.284 answer `431` above 16 KiB.

Start with the first of these that applies to your gateway:

* **Gateway older than v2.1.284**: upgrade the gateway
* **`limits.max_request_header_bytes` set**: raise the value or remove the key
* **Neither applies, or `431` continues afterward**: have your IdP emit fewer groups. [Identity provider setup](#identity-provider-setup) covers how Okta, Microsoft Entra ID, and Google Workspace supply groups
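
If you keep the key, this sketch shows a raised limit in `gateway.yaml`. The 128 KiB value is an assumption for illustration; pick one above the largest header total your developers send.

```yaml theme={null}
limits:
  # Assumed value: 128 KiB = 128 * 1024 bytes.
  # Without this key, the gateway accepts up to 256 KiB (262144 bytes).
  max_request_header_bytes: 131072
```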

When you trim the groups claim, keep the groups named in these settings:

* **[`oidc.allowed_groups`](/docs/en/claude-apps-gateway-config#oidc)**: decides who can sign in
* **[`admin.admin_groups`](/docs/en/claude-apps-gateway-config#admin)**: decides who can call the admin API with their gateway session
* **`match.groups` in [`managed.policies`](/docs/en/claude-apps-gateway-config#managed)**: decides which policy applies to a developer
* **`groups` on an [upstream](/docs/en/claude-apps-gateway-config#send-each-team-to-its-own-upstream)**: decides which upstreams serve a developer
* **`rbac_group` [spend caps](/docs/en/claude-apps-gateway-spend-limits)**: decide which group caps apply to a developer
* **`attributionProject` in [Claude Code settings](/docs/en/claude-apps-gateway-spend-limits#log-spend-by-group)**: names the group that each developer's spend is logged under
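
This sketch shows where the first four settings name groups in `gateway.yaml`, so you know which entries to collect before you filter the claim. The group names and the `env` entry are hypothetical, the `upstreams` list layout is an assumption, and unrelated keys are omitted. It doesn't show spend caps or `attributionProject`, so check those separately.

```yaml theme={null}
# All group names below are hypothetical.
oidc:
  allowed_groups:
    - claude-users # Who can sign in
admin:
  admin_groups:
    - claude-admins # Who can call the admin API
managed:
  policies:
    - match:
        groups:
          - contractors # Who this policy applies to
      cli:
        env:
          EXAMPLE_VARIABLE: "1" # Hypothetical setting
upstreams:
  - provider: anthropic
    groups:
      - ml-research # Who this upstream serves
```

With this file, the trimmed claim still needs to carry `claude-users`, `claude-admins`, `contractors`, and `ml-research` for the developers who belong to them.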

### Long thinking ends in proxy timeouts

If your upstream is `provider: anthropic`, use [Long thinking on an Anthropic API upstream](#long-thinking-on-an-anthropic-api-upstream) instead.

If turns fail after long thinking and your proxy logs one or two roughly 12.5-minute requests followed by a run of `504` errors, raise [`CLAUDE_STREAM_IDLE_TIMEOUT_MS`](/docs/en/env-vars) in a gateway policy.

Claude Code ends the long stream, then retries without streaming:

* **Each long request**: a stream that delivers its first response event, `message_start`, and then only pings while Claude thinks. With default settings, Claude Code ends that stream after about 12.5 minutes.
* **The `504` errors**: Claude Code re-sends the request [without streaming](/docs/en/errors#streaming-response-ended-before-any-complete-data-was-received), then retries. A slow reply to one of those requests hits the proxy's timeout.

Raising only the proxy's timeout isn't enough: non-streaming requests still fail once a reply takes longer than Claude Code's own wait, 300 seconds by default.

#### Confirm the cause

Have a developer reproduce the failure with `claude --debug-file ./claude-debug.txt`, then search that file for this line:

```text theme={null}
Error streaming, falling back to non-streaming mode: Stream idle timeout - no chunks received
```

If your developers already set [`CLAUDE_CODE_DISABLE_NONSTREAMING_FALLBACK`](/docs/en/env-vars) to `1`, Claude Code doesn't re-send the request without streaming, and the turn ends with `API Error: Stream idle timeout - no chunks received`. The same fix applies.

#### Pick a value

Pick a `CLAUDE_STREAM_IDLE_TIMEOUT_MS` value, in milliseconds, that keeps the stream open through your longest thinking pause. If you don't know how long that pause is, start with `1800000`.

A stream can stay on pings alone for about 7.5 minutes longer than the value:

| `CLAUDE_STREAM_IDLE_TIMEOUT_MS` | A stream can stay on pings alone for |
| - | - |
| `300000`, the default | About 12.5 minutes |
| `900000` | About 22.5 minutes |
| `1800000` | About 37.5 minutes |

If an upstream hangs while the gateway keeps sending pings, plan for up to two streams of that length before Claude Code gives up on streaming.
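
As a rough sizing sketch, let $V$ be the value in milliseconds, $T$ the minutes a stream can stay on pings alone, and $P$ your longest thinking pause in minutes. These symbols and the 25-minute pause are assumptions for illustration, and the 7.5-minute offset is approximate.

$$
T \approx \frac{V}{60000} + 7.5, \qquad T \ge P \;\Rightarrow\; V \gtrsim 60000\,(P - 7.5)
$$

For $P = 25$, that gives $V \gtrsim 60000 \times 17.5 = 1050000$, so `900000` falls short and `1800000` covers it. At `1800000`, two hung streams take about $2 \times 37.5 = 75$ minutes.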

#### Deliver the value in a policy

Before you add the first policy that delivers settings, read [How Claude Code combines managed sources](/docs/en/managed-settings#how-claude-code-combines-managed-sources). By default, that policy turns off most MDM and `managed-settings.json` settings.

Add the `env` entry to each policy in `gateway.yaml` that already delivers Claude Code settings to the developers you want to cover. Put it under the `code`, `cli`, or `settings` key that policy already has. See [`managed`](/docs/en/claude-apps-gateway-config#managed) for how policies match and inherit.

This example adds the entry to a `match: {}` policy keyed `cli`:

```yaml theme={null}
managed:
  policies:
    - match: {}
      cli:
        env:
          CLAUDE_STREAM_IDLE_TIMEOUT_MS: "1800000"
```

With the `cli` key, you cover terminal, IDE extension, and Agent SDK sessions. For Claude Desktop's Code tab, see [Choose `cli` or `code`](/docs/en/claude-apps-gateway-config#choose-cli-or-code).
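
If more than one policy delivers settings, the entry goes in each one. This sketch assumes two policies keyed `cli` and a hypothetical group named `ml-research`; their order and other settings follow whatever your file already has.

```yaml theme={null}
managed:
  policies:
    # Existing policy for a hypothetical group.
    - match:
        groups:
          - ml-research
      cli:
        env:
          CLAUDE_STREAM_IDLE_TIMEOUT_MS: "1800000"
    # Existing match: {} policy.
    - match: {}
      cli:
        env:
          CLAUDE_STREAM_IDLE_TIMEOUT_MS: "1800000"
```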

Restart the gateway so that it reads the edited file. Then have developers restart Claude Code to pick up the new `CLAUDE_STREAM_IDLE_TIMEOUT_MS` value.

### Long thinking on an Anthropic API upstream

If `provider: anthropic` is the model's only upstream and your proxy logs one or two roughly 20-minute requests followed by `502` or `504` errors, raise [`CLAUDE_STREAM_IDLE_TIMEOUT_MS`](/docs/en/env-vars) in a gateway policy. Leave [`timeouts.upstream_ttfb_ms`](/docs/en/claude-apps-gateway-config#http-tuning) as it is for this fix.

[Confirm the cause](#confirm-the-cause), then pick the value whose time covers your longest thinking pause: about 20 minutes at the default, 30 at `900000`, and 45 at `1800000`. Then follow [Deliver the value in a policy](#deliver-the-value-in-a-policy).
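
Those three figures are each about 15 minutes longer than the value, which suggests a rough sizing sketch. The offset is inferred from the figures above rather than documented as a formula, and the symbols are assumptions: $V$ is the value in milliseconds, $T$ the minutes the stream stays open, and $P$ your longest thinking pause in minutes.

$$
T \approx \frac{V}{60000} + 15, \qquad T \ge P \;\Rightarrow\; V \gtrsim 60000\,(P - 15)
$$

For a hypothetical $P = 40$, that gives $V \gtrsim 60000 \times 25 = 1500000$, so of the listed values only `1800000` covers the pause.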

## Related

* [Claude apps gateway overview](/docs/en/claude-apps-gateway): quickstart and developer connection
* [Configuration reference](/docs/en/claude-apps-gateway-config): every `gateway.yaml` option