# Deploy Claude apps gateway on AWS
Source: https://code.claude.com/docs/en/claude-apps-gateway-on-aws

A worked example of running Claude apps gateway on AWS: ECS Fargate or EKS, Amazon RDS for PostgreSQL, AWS Secrets Manager, and IAM-role auth to Amazon Bedrock.

> [!NOTE]
>
> This page walks through one way to run Claude apps gateway on AWS. The configuration is a working example for customer-managed infrastructure rather than a supported production deployment; use it to see how the pieces fit together before adapting it to your own environment. For the platform-agnostic requirements, see the [deployment guide](/docs/en/claude-apps-gateway-deploy).

This example provisions Claude apps gateway on AWS with Amazon Bedrock as the model upstream, using either [Amazon ECS](https://aws.amazon.com/ecs/) on [AWS Fargate](https://aws.amazon.com/fargate/) or [Amazon EKS](https://aws.amazon.com/eks/) for compute. [Okta](https://www.okta.com/) is the example identity provider (IdP), but any OpenID Connect (OIDC) compliant IdP works; see [Identity provider setup](/docs/en/claude-apps-gateway-deploy#identity-provider-setup) for per-IdP details.

> [!NOTE]
>
> Bedrock isn't the only Claude upstream on AWS. The gateway also supports Claude Platform on AWS, the Anthropic-operated Claude API with AWS authentication and AWS Marketplace billing, in place of Bedrock or alongside it. Its upstream entry, credentials, and IAM permissions differ from this page's Bedrock-scoped ones; the [Claude Platform on AWS upstream reference](/docs/en/claude-apps-gateway-config#claude-platform-on-aws) covers what changes, and the rest of this page applies unchanged.

## Architecture

Claude apps gateway runs as a private HTTPS endpoint on your network that developers sign in to through your IdP. Their Claude Code sessions reach Claude models on Amazon Bedrock through the gateway's IAM role, so no model credentials land on developer machines.

![Diagram of Claude apps gateway on AWS: Claude Code clients connect over HTTPS to an internal Application Load Balancer fronting the gateway (ECS Fargate or EKS), which runs in private subnets alongside an Amazon RDS for PostgreSQL instance for session state. The gateway signs users in via OIDC against the corporate IdP, reads secrets from AWS Secrets Manager, forwards model requests to Amazon Bedrock using its IAM role, and pulls its image from Amazon ECR at deploy.](https://mintcdn.com/claude-code/gL7ZNMqlDOLl_1GR/images/claude-gateway-aws-architecture.svg?fit=max\&auto=format\&n=gL7ZNMqlDOLl_1GR\&q=85\&s=2b2c53a5972f2c9c4fde9e0911bb0b3c)

The example architecture, with Amazon Bedrock as the model upstream. A Claude Platform on AWS upstream occupies the same position.

The example uses these AWS resources:

* **Amazon ECS on AWS Fargate** service or **Amazon EKS** Deployment running the gateway container
* **Amazon ECR** repository for the gateway image
* **Amazon RDS for PostgreSQL** instance in private subnets, not publicly accessible, for the gateway's [store](/docs/en/claude-apps-gateway-config#store)
* **AWS Secrets Manager** secrets for the JWT signing key, the OIDC client secret, and the Postgres URL
* **IAM role** with `bedrock:InvokeModel`, `bedrock:InvokeModelWithResponseStream`, and `bedrock:CountTokens`, attached as the ECS task role or bound via IAM Roles for Service Accounts (IRSA) on EKS
* **Internal Application Load Balancer** for HTTPS

## Prerequisites

Have these in place before you start:

* An AWS account with permission to create the [example's resources](#architecture)
* The [AWS CLI v2](https://docs.aws.amazon.com/cli/latest/userguide/getting-started-install.html) installed and [authenticated](https://docs.aws.amazon.com/cli/latest/userguide/cli-chap-authentication.html), plus [Docker](https://docs.docker.com/get-started/get-docker/), `openssl`, and `curl` installed locally
* A [VPC](https://docs.aws.amazon.com/vpc/latest/userguide/what-is-amazon-vpc.html) with at least two [private subnets](https://docs.aws.amazon.com/vpc/latest/userguide/configure-subnets.html) in different Availability Zones, with outbound internet access through a [NAT gateway](https://docs.aws.amazon.com/vpc/latest/userguide/vpc-nat-gateway.html); the internal load balancer needs subnets in two AZs, and the gateway needs egress to Bedrock and your IdP
* An Okta OIDC web application with redirect URI `https://<gateway-host>/oauth/callback`; see [Identity provider setup](/docs/en/claude-apps-gateway-deploy#identity-provider-setup)
* A TLS hostname for the gateway, typically an internal DNS name in a [Route 53 private hosted zone](https://docs.aws.amazon.com/Route53/latest/DeveloperGuide/hosted-zones-private.html) pointing at the load balancer, with an [ACM certificate](https://docs.aws.amazon.com/acm/latest/userguide/gs.html) for that name, imported or issued by [AWS Private CA](https://docs.aws.amazon.com/privateca/latest/userguide/PcaWelcome.html)

### Set your environment variables

The commands on this page read four values from your shell: `AWS_REGION`, `ACCOUNT_ID`, `VPC_ID`, and `PRIVATE_SUBNETS`.

Pick a US region where Bedrock serves the Claude models you need. The walkthrough relies on the gateway's built-in model catalog, which resolves to `us.anthropic.*` inference profiles, and the IAM policy grants those ARNs. In a non-US region, add a [`models:` block](/docs/en/claude-apps-gateway-config#models) with that geography's inference-profile IDs, and change the `us.` prefix in the IAM policy's inference-profile ARN to match.
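
One way to see which profile IDs a region offers is to list them and keep the Anthropic ones. This is a minimal sketch: `list_claude_profiles` is a hypothetical helper name, and it assumes your CLI identity has `bedrock:ListInferenceProfiles`.

```bash theme={null}
# list_claude_profiles is a hypothetical helper name.
# Prints the Anthropic inference-profile IDs in the given region, one per line.
list_claude_profiles() {
  aws bedrock list-inference-profiles --region "$1" \
    --query 'inferenceProfileSummaries[].inferenceProfileId' --output text \
    | tr '\t' '\n' | grep '\.anthropic\.' | sort
}
```

Run it as `list_claude_profiles us-east-1`. The text before `.anthropic.` in each ID is the prefix the IAM policy has to cover.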

If you don't have the VPC ID at hand, list your VPCs with `aws ec2 describe-vpcs`, then list that VPC's subnets to find two private ones in different Availability Zones:

```bash theme={null}
aws ec2 describe-subnets --filters "Name=vpc-id,Values=<your-vpc-id>" \
  --query 'Subnets[].{ID:SubnetId,AZ:AvailabilityZone,CIDR:CidrBlock}' --output table
```

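Export all four before continuing. Later commands expand `$PRIVATE_SUBNETS` unquoted so the shell splits it into separate subnet IDs; bash does this by default and zsh doesn't, so run them in bash: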

```bash theme={null}
export AWS_REGION=us-east-1   # a US region where Bedrock serves the Claude models you need
export ACCOUNT_ID="$(aws sts get-caller-identity --query Account --output text)"
export VPC_ID="<your-vpc-id>"
export PRIVATE_SUBNETS="<subnet-id-a> <subnet-id-b>"
```
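
A wrong or missing value here only surfaces several steps later, so a quick check can save a partial rollback. This sketch, using the hypothetical helper name `check_env`, confirms that all four variables are exported and that the subnets belong to the VPC and span at least two AZs. It doesn't check that the subnets are private.

```bash theme={null}
# check_env is a hypothetical helper name.
check_env() {
  local name value azs
  for name in AWS_REGION ACCOUNT_ID VPC_ID PRIVATE_SUBNETS; do
    value="$(printenv "$name" || true)"
    # Reject empty values and leftover <placeholder> text.
    case "$value" in
      ''|*'<'*) echo "$name is not exported or is still a placeholder" >&2; return 1 ;;
    esac
  done
  # Count the distinct AZs among the listed subnets that are in $VPC_ID.
  azs="$(aws ec2 describe-subnets --subnet-ids $PRIVATE_SUBNETS \
    --filters "Name=vpc-id,Values=$VPC_ID" \
    --query 'Subnets[].AvailabilityZone' --output text \
    | tr '\t' '\n' | sort -u | grep -c . || true)"
  if [ "$azs" -lt 2 ]; then
    echo "subnets in $VPC_ID span $azs AZ(s); the load balancer needs 2" >&2
    return 1
  fi
  echo "environment ok"
}
```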

## Deploy the gateway

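The steps below provision the full deployment with `aws` commands. Run them in one shell session, because later steps read variables that earlier steps set, such as `$DB_SG` and `$GATEWAY_POSTGRES_URL`.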

**1. Create the security groups**

Three security groups chain the traffic path and allow only this inbound traffic:

* Your corporate network to the load balancer on 443
* The load balancer to the gateway on 8080
* The gateway to Postgres on 5432

Create the groups and their rules:

```bash theme={null}
ALB_SG="$(aws ec2 create-security-group --group-name claude-gateway-alb \
  --description "Claude gateway ALB" --vpc-id "$VPC_ID" \
  --query GroupId --output text)"
GW_SG="$(aws ec2 create-security-group --group-name claude-gateway-svc \
  --description "Claude gateway service" --vpc-id "$VPC_ID" \
  --query GroupId --output text)"
DB_SG="$(aws ec2 create-security-group --group-name claude-gateway-db \
  --description "Claude gateway Postgres" --vpc-id "$VPC_ID" \
  --query GroupId --output text)"

aws ec2 authorize-security-group-ingress --group-id "$ALB_SG" \
  --protocol tcp --port 443 --cidr <your-corporate-cidr>
aws ec2 authorize-security-group-ingress --group-id "$GW_SG" \
  --protocol tcp --port 8080 --source-group "$ALB_SG"
aws ec2 authorize-security-group-ingress --group-id "$DB_SG" \
  --protocol tcp --port 5432 --source-group "$GW_SG"
```

On EKS, `$ALB_SG` and `$GW_SG` go unused. The EKS tab of the deploy step covers what replaces them.
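
The database group still needs an inbound rule for the EKS workload. This sketch assumes the gateway pods send traffic from the EKS-created cluster security group; if your nodes or pods use a different group, pass that group's ID to the ingress call instead. `allow_eks_to_db` is a hypothetical helper name.

```bash theme={null}
# allow_eks_to_db is a hypothetical helper name; $1 is the EKS cluster name.
# Assumption: gateway pods use the cluster security group.
allow_eks_to_db() {
  local cluster_sg
  cluster_sg="$(aws eks describe-cluster --name "$1" \
    --query cluster.resourcesVpcConfig.clusterSecurityGroupId \
    --output text)" || return 1
  # Same Postgres rule as on ECS, with the cluster group as the source.
  aws ec2 authorize-security-group-ingress --group-id "$DB_SG" \
    --protocol tcp --port 5432 --source-group "$cluster_sg"
}
```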

**2. Create the IAM roles and submit the use case form**

The gateway runs with a dedicated task role whose only permission is invoking Claude models on Bedrock. Per the [Bedrock upstream reference](/docs/en/claude-apps-gateway-config#amazon-bedrock), the policy must cover both the cross-region inference-profile ARNs and the underlying foundation-model ARNs:

```bash theme={null}
cat > bedrock-invoke.json <<EOF
{
  "Version": "2012-10-17",
  "Statement": [{
    "Effect": "Allow",
    "Action": ["bedrock:InvokeModel", "bedrock:InvokeModelWithResponseStream", "bedrock:CountTokens"],
    "Resource": [
      "arn:aws:bedrock:${AWS_REGION}:${ACCOUNT_ID}:inference-profile/us.anthropic.*",
      "arn:aws:bedrock:*::foundation-model/anthropic.*"
    ]
  }]
}
EOF
cat > ecs-trust.json <<'EOF'
{
  "Version": "2012-10-17",
  "Statement": [{
    "Effect": "Allow",
    "Principal": { "Service": "ecs-tasks.amazonaws.com" },
    "Action": "sts:AssumeRole"
  }]
}
EOF

aws iam create-role --role-name claude-gateway-task \
  --assume-role-policy-document file://ecs-trust.json
aws iam put-role-policy --role-name claude-gateway-task \
  --policy-name bedrock-invoke --policy-document file://bedrock-invoke.json
```
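
To check that the policy covers both ARN families before anything is deployed, you can run the role through the IAM policy simulator. This is a sketch: `check_bedrock_policy` is a hypothetical helper name, and it assumes a US inference profile is named `us.` plus the foundation-model ID.

```bash theme={null}
# check_bedrock_policy is a hypothetical helper name.
# $1 is a bare foundation-model ID that starts with "anthropic.".
# Assumption: the matching US inference-profile ID is "us.$1".
check_bedrock_policy() {
  local arn
  for arn in \
    "arn:aws:bedrock:${AWS_REGION}:${ACCOUNT_ID}:inference-profile/us.$1" \
    "arn:aws:bedrock:${AWS_REGION}::foundation-model/$1"; do
    echo "$arn"
    # Prints one action and decision pair per line for this ARN.
    aws iam simulate-principal-policy \
      --policy-source-arn "arn:aws:iam::${ACCOUNT_ID}:role/claude-gateway-task" \
      --action-names bedrock:InvokeModel bedrock:InvokeModelWithResponseStream \
      --resource-arns "$arn" \
      --query 'EvaluationResults[].[EvalActionName,EvalDecision]' --output text
  done
}
```

Every decision should read `allowed`. The simulator evaluates policies only, so it says nothing about the use case form.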

ECS also needs an execution role, which the ECS agent itself uses to pull the image from ECR and inject the Secrets Manager values created later:

```bash theme={null}
aws iam create-role --role-name claude-gateway-execution \
  --assume-role-policy-document file://ecs-trust.json
aws iam attach-role-policy --role-name claude-gateway-execution \
  --policy-arn arn:aws:iam::aws:policy/service-role/AmazonECSTaskExecutionRolePolicy
cat > secrets-read.json <<EOF
{
  "Version": "2012-10-17",
  "Statement": [{
    "Effect": "Allow",
    "Action": ["secretsmanager:GetSecretValue", "secretsmanager:DescribeSecret"],
    "Resource": [
      "arn:aws:secretsmanager:${AWS_REGION}:${ACCOUNT_ID}:secret:gateway-jwt-secret-??????",
      "arn:aws:secretsmanager:${AWS_REGION}:${ACCOUNT_ID}:secret:gateway-oidc-client-secret-??????",
      "arn:aws:secretsmanager:${AWS_REGION}:${ACCOUNT_ID}:secret:gateway-postgres-url-??????"
    ]
  }]
}
EOF
aws iam put-role-policy --role-name claude-gateway-execution \
  --policy-name read-gateway-secrets --policy-document file://secrets-read.json
```

Keep one ARN per secret, with the trailing `-??????` that matches exactly the six random characters Secrets Manager appends. A `*` wildcard would also match other secrets in a shared account.
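
IAM treats `?` as any single character and `*` as any sequence of characters, much like a shell glob, so a `case` pattern can illustrate the difference locally. The `matches` helper, the `-old` secret, and both suffixes are made up for the example.

```bash theme={null}
# matches is a hypothetical helper: $1 is a pattern, $2 is the tail of an ARN.
# $1 is left unquoted so the shell treats ? and * as wildcards.
matches() {
  case "$2" in
    $1) echo "match" ;;
    *)  echo "no match" ;;
  esac
}

# The intended secret plus a made-up six-character suffix.
matches 'gateway-jwt-secret-??????' 'gateway-jwt-secret-Ab12Cd'      # match
# A hypothetical second secret named gateway-jwt-secret-old.
matches 'gateway-jwt-secret-??????' 'gateway-jwt-secret-old-Xy34Zw'  # no match
matches 'gateway-jwt-secret*'       'gateway-jwt-secret-old-Xy34Zw'  # match
```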

The IAM policy grants the gateway permission to call Bedrock, and Bedrock enables model access by default in commercial regions. The remaining account-level gate is Anthropic's one-time use case form: if no one in your account has submitted it, open the [Amazon Bedrock console](https://console.aws.amazon.com/bedrock/), select an Anthropic model from the Model catalog, and complete the form. Access is granted immediately after submission; see [Claude Code on Amazon Bedrock](/docs/en/amazon-bedrock#1-submit-use-case-details) for the AWS Organizations form and the IAM permissions the submitter needs.

The EKS track reuses both policy documents on an IRSA role instead of the two ECS roles; see the deploy step.

**3. Provision Amazon RDS for PostgreSQL**

The instance runs Postgres 16 in the private subnets, with no public address and storage encryption on.

First, create the subnet group that places the database in the private subnets, and a parameter group with `rds.force_ssl=1` so the server rejects plaintext connections:

```bash theme={null}
aws rds create-db-subnet-group --db-subnet-group-name claude-gateway-db \
  --db-subnet-group-description "Claude gateway" --subnet-ids $PRIVATE_SUBNETS

PG_VERSION=16
PG_FAMILY="postgres${PG_VERSION}"
aws rds create-db-parameter-group --db-parameter-group-name claude-gateway-db \
  --db-parameter-group-family "$PG_FAMILY" \
  --description "Claude gateway - require TLS on every connection"
aws rds modify-db-parameter-group --db-parameter-group-name claude-gateway-db \
  --parameters "ParameterName=rds.force_ssl,ParameterValue=1,ApplyMethod=immediate"
```

Then create the instance with a generated master password. The password is hex, so it needs no escaping when it goes into the connection string:

```bash theme={null}
PGPASS="$(openssl rand -hex 24)"
aws rds create-db-instance --db-instance-identifier claude-gateway-db \
  --engine postgres --engine-version "$PG_VERSION" \
  --db-instance-class db.t4g.micro \
  --allocated-storage 20 --db-name claude_gateway \
  --master-username gateway --master-user-password "$PGPASS" \
  --db-subnet-group-name claude-gateway-db \
  --db-parameter-group-name claude-gateway-db \
  --vpc-security-group-ids "$DB_SG" \
  --no-publicly-accessible --storage-encrypted
```

The literal `--master-user-password` argument is visible in the process table and in audit/EDR logs while the command runs. On a shared or monitored host, pass the password via `--cli-input-json` from a `0600` file instead, as `setup.sh` in the [companion bundle](#terraform-reference) does.
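
A minimal sketch of that approach, not the code in `setup.sh`, puts only the password in the JSON file and leaves the other arguments on the command line. `create_db_instance` is a hypothetical helper name, and it assumes `PGPASS` is the hex value generated earlier, which needs no JSON escaping.

```bash theme={null}
# create_db_instance is a hypothetical helper name.
# Assumption: $PGPASS is hex, so it is safe to embed in JSON unescaped.
create_db_instance() {
  local input rc=0
  input="$(mktemp)" || return 1   # mktemp creates the file with mode 0600
  # printf is a shell builtin, so the password never becomes a process argument.
  printf '{"MasterUserPassword": "%s"}\n' "$PGPASS" > "$input"
  aws rds create-db-instance --cli-input-json "file://$input" \
    --db-instance-identifier claude-gateway-db \
    --engine postgres --engine-version "$PG_VERSION" \
    --db-instance-class db.t4g.micro \
    --allocated-storage 20 --db-name claude_gateway \
    --master-username gateway \
    --db-subnet-group-name claude-gateway-db \
    --db-parameter-group-name claude-gateway-db \
    --vpc-security-group-ids "$DB_SG" \
    --no-publicly-accessible --storage-encrypted || rc=$?
  rm -f "$input"   # remove the file whether or not the call succeeded
  return "$rc"
}
```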

Wait for the instance to come up, which can take several minutes, then read its private endpoint and assemble the connection string the gateway will use:

```bash theme={null}
aws rds wait db-instance-available --db-instance-identifier claude-gateway-db
DB_HOST="$(aws rds describe-db-instances --db-instance-identifier claude-gateway-db \
  --query 'DBInstances[0].Endpoint.Address' --output text)"
GATEWAY_POSTGRES_URL="postgres://gateway:${PGPASS}@${DB_HOST}:5432/claude_gateway?sslmode=verify-full"
```

With `sslmode=verify-full`, the gateway encrypts the connection and verifies the RDS server certificate's chain and hostname.

**4. Write gateway.yaml**

The `upstreams` block points at Bedrock with `auth: {}`, so the gateway authenticates via the AWS default credential chain from the task role on ECS or the IRSA role on EKS. See the [configuration reference](/docs/en/claude-apps-gateway-config) for every field.

Two `listen` fields describe what fronts the gateway:

* `public_url`: the external `https://` origin, required for any non-loopback bind; see the [`listen` reference](/docs/en/claude-apps-gateway-config#listen). The gateway builds the IdP `redirect_uri` and its discovery document only from this value, never from `X-Forwarded-*` headers.
* `trusted_proxies`: the front end's source ranges. The gateway honors `X-Forwarded-For` only when the TCP peer is in this list, then walks the chain past trusted hops, so per-IP sign-in rate limits and audit events record developer IPs instead of the load balancer's.

On both tracks the front end is an internal ALB, whose nodes take addresses from the subnets it's attached to. Set `trusted_proxies` to those subnets' CIDRs. This trusts every host in those subnets as a proxy, so make sure your corporate CIDR (the ALB's ingress source) doesn't overlap them, and don't share the subnets with untrusted workloads that could spoof client IPs via `X-Forwarded-For`.
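
The sketch below models why the overlap matters. It isn't the gateway's code: it assumes the common right-to-left walk, where the first untrusted address is taken as the client, handles IPv4 only, and uses made-up function names and addresses.

```bash theme={null}
# Hypothetical model of trusted-proxy handling; all names and IPs are made up.
TRUSTED_PROXIES="10.0.1.0/24 10.0.2.0/24"

# Converts a dotted-quad address to an integer.
ip_to_int() {
  set -- $(echo "$1" | tr '.' ' ')
  echo $(( ($1 << 24) | ($2 << 16) | ($3 << 8) | $4 ))
}

# Succeeds when $1 falls inside any trusted CIDR.
is_trusted() {
  local cidr host_bits
  for cidr in $TRUSTED_PROXIES; do
    host_bits=$(( 32 - ${cidr#*/} ))
    if [ $(( $(ip_to_int "$1") >> host_bits )) -eq \
         $(( $(ip_to_int "${cidr%/*}") >> host_bits )) ]; then
      return 0
    fi
  done
  return 1
}

# $1 is the TCP peer, $2 is the X-Forwarded-For value.
# Assumption: the chain is walked from the right while the current hop is trusted.
client_ip() {
  local ip="$1" chain
  chain="$(printf '%s' "$2" | tr -d ' ')"
  while [ -n "$chain" ] && is_trusted "$ip"; do
    ip="${chain##*,}"
    case "$chain" in
      *,*) chain="${chain%,*}" ;;
      *)   chain="" ;;
    esac
  done
  echo "$ip"
}

# Developer behind the ALB: the spoofed left-hand entry is ignored.
client_ip 10.0.1.17 "203.0.113.9, 10.20.0.5"   # 10.20.0.5
# Untrusted peer: the header is ignored entirely.
client_ip 10.20.0.5 "203.0.113.9"              # 10.20.0.5
# Caller inside a trusted subnet: its spoofed entry is accepted.
client_ip 10.0.1.17 "10.20.0.99, 10.0.2.40"    # 10.20.0.99
```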

Save this config as `gateway.yaml`, with your own hostname, subnet CIDRs, Okta values, email domain, and region:

```yaml gateway.yaml theme={null}
listen:
  host: 0.0.0.0
  port: 8080
  public_url: https://claude-gateway.internal.example.com
  trusted_proxies: [<your-alb-subnet-cidrs>]

oidc:
  issuer: https://example.okta.com
  client_id: 0oa1example2
  client_secret: ${OIDC_CLIENT_SECRET}           # EKS: ${file:/secrets/oidc-client-secret}
  allowed_email_domains: [example.com]
  # The Okta org authorization server returns a thin id_token that omits
  # email and groups; the gateway fills them from /userinfo.
  userinfo_fallback: true
  # Okta emits groups only when the `groups` scope is requested and the
  # app's groups claim filter allows them.
  scopes: [openid, profile, email, offline_access, groups]

session:
  jwt_secret: ${GATEWAY_JWT_SECRET}              # EKS: ${file:/secrets/jwt-secret}
  ttl_hours: 8                                   # session lifetime; lower toward 1
                                                 # for tighter revocation

store:
  postgres_url: ${GATEWAY_POSTGRES_URL}          # EKS: ${file:/secrets/postgres-url}
  # readiness_grace_seconds: 300                 # keep passing the health check
                                                 # through an RDS failover

upstreams:
  - provider: bedrock
    region: <your-region>                        # match $AWS_REGION so the IAM
                                                 # policy's ARNs cover it
    auth: {}                                     # AWS default credential chain:
                                                 # ECS task role, or IRSA on EKS
```
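
To fill in `<your-alb-subnet-cidrs>`, you can read the CIDRs from the subnets themselves. This sketch assumes the ALB attaches to `$PRIVATE_SUBNETS`, as it does on the ECS track; on EKS, use whichever subnets the controller places the ALB in. `print_trusted_proxies` is a hypothetical helper name.

```bash theme={null}
# print_trusted_proxies is a hypothetical helper name.
# Assumption: the ALB is attached to $PRIVATE_SUBNETS.
print_trusted_proxies() {
  local cidrs
  # Text output is tab-separated; turn it into a YAML flow sequence.
  cidrs="$(aws ec2 describe-subnets --subnet-ids $PRIVATE_SUBNETS \
    --query 'Subnets[].CidrBlock' --output text \
    | sed 's/[[:space:]]\{1,\}/, /g')"
  echo "trusted_proxies: [$cidrs]"
}
```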

> [!NOTE]
>
> Only the `oidc` block is Okta-specific. To use Microsoft Entra ID instead, set `issuer` to `https://login.microsoftonline.com/<tenant-id>/v2.0`, and remove the `userinfo_fallback` key and the `groups` scope. To match [`managed.policies`](/docs/en/claude-apps-gateway-config#managed) on Entra groups, see [Configure Microsoft Entra ID](/docs/en/claude-apps-gateway-deploy#configure-microsoft-entra-id).

**5. Store secrets in AWS Secrets Manager**

Create three secrets; the execution role from the IAM step can already read them:

```bash theme={null}
aws secretsmanager create-secret --name gateway-jwt-secret \
  --secret-string "$(openssl rand -base64 32)"
aws secretsmanager create-secret --name gateway-oidc-client-secret \
  --secret-string '<your-okta-client-secret>'
aws secretsmanager create-secret --name gateway-postgres-url \
  --secret-string "$GATEWAY_POSTGRES_URL"
```

Note the ARN each call prints; the ECS task definition references secrets by ARN.
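
If you lose that output, you can look the ARNs up again by name without reading the secret values. A small sketch, with `print_secret_arns` as a hypothetical helper name:

```bash theme={null}
# print_secret_arns is a hypothetical helper name.
# describe-secret returns metadata only, never the secret value.
print_secret_arns() {
  local name
  for name in gateway-jwt-secret gateway-oidc-client-secret gateway-postgres-url; do
    printf '%s %s\n' "$name" "$(aws secretsmanager describe-secret \
      --secret-id "$name" --query ARN --output text)"
  done
}
```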

> [!NOTE]
>
> Literal `--secret-string` arguments are visible in the process table and in audit/EDR logs while each command runs. On a shared or monitored host, put the value in a `0600` file and pass `--secret-string file://<path>` instead.
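
A minimal sketch of the file-based variant reads the value from stdin, so it never appears as an argument. `create_secret_from_stdin` is a hypothetical helper name, and it assumes single-line values, which holds for all three secrets here.

```bash theme={null}
# create_secret_from_stdin is a hypothetical helper name; $1 is the secret name.
# Assumption: the value is a single line.
create_secret_from_stdin() {
  local file rc=0
  file="$(mktemp)" || return 1   # mktemp creates the file with mode 0600
  # Drop newlines so a trailing one doesn't become part of the stored value.
  tr -d '\n' > "$file"
  aws secretsmanager create-secret --name "$1" \
    --secret-string "file://$file" --query ARN --output text || rc=$?
  rm -f "$file"
  return "$rc"
}
```

For example, `openssl rand -base64 32 | create_secret_from_stdin gateway-jwt-secret` creates the signing key and prints its ARN.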

The `gateway.yaml` file contains no secret values, because every credential resolves at boot through [`${VAR}` or `${file:...}` expansion](/docs/en/claude-apps-gateway-config#secret-expansion).

The config and the secrets reach the container differently on each track:

* On ECS, the next step's build copies `gateway.yaml` into the image, and the task definition injects the three secrets as environment variables.
* On EKS, mount `gateway.yaml` from a ConfigMap and the secrets as files at `/secrets`, referenced as `${file:/secrets/...}`. Source the Kubernetes Secrets from Secrets Manager with External Secrets Operator or the Secrets Store CSI driver's AWS provider, or create them directly with `kubectl`.
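
For the direct `kubectl` route, one option is to copy the three values out of Secrets Manager into files named after the `${file:/secrets/...}` paths. In this sketch the object names `gateway-config` and `gateway-secrets` and the function name are assumptions, and the `claude-gateway` namespace from the deploy step must already exist.

```bash theme={null}
# create_k8s_config, gateway-config, and gateway-secrets are hypothetical names.
create_k8s_config() {
  local dir key value rc=0
  dir="$(mktemp -d)" || return 1   # readable only by the current user
  for key in jwt-secret oidc-client-secret postgres-url; do
    value="$(aws secretsmanager get-secret-value --secret-id "gateway-$key" \
      --query SecretString --output text)" || { rm -rf "$dir"; return 1; }
    printf '%s' "$value" > "$dir/$key"   # no trailing newline
  done
  kubectl -n claude-gateway create configmap gateway-config \
    --from-file=gateway.yaml || rc=$?
  # Each file name in the directory becomes a key in the Secret.
  kubectl -n claude-gateway create secret generic gateway-secrets \
    --from-file="$dir" || rc=$?
  rm -rf "$dir"
  return "$rc"
}
```

This is a one-time copy, so a value rotated in Secrets Manager doesn't reach the cluster until you recreate the Secret.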

**6. Build and push the image to Amazon ECR**

Build the image per the [container image requirements](/docs/en/claude-apps-gateway-deploy#container-image), placing the `linux-x64` glibc binary at `./claude` in the build context.

Write your own Dockerfile or start from the [companion bundle](#terraform-reference)'s [`Dockerfile`](https://github.com/anthropics/claude-code/blob/main/examples/gateway/aws/Dockerfile), which copies your filled-in `gateway.yaml` into the image at `/etc/claude/gateway.yaml`. On ECS, your own Dockerfile must also copy the file to that path.

The image also needs the AWS RDS certificate bundle as the trust anchor for the connection string's `sslmode=verify-full`.

AWS rotates the certificate bundle, so download it into the build context for each build:

```bash theme={null}
curl -fL --proto '=https' -o rds-global-bundle.pem \
  https://truststore.pki.rds.amazonaws.com/global/global-bundle.pem
```

If you write your own Dockerfile, add the two lines that copy and trust the certificate bundle:

```dockerfile theme={null}
COPY rds-global-bundle.pem /etc/claude/rds-global-bundle.pem
ENV NODE_EXTRA_CA_CERTS=/etc/claude/rds-global-bundle.pem
```

Create the ECR repository and sign Docker in to it. With immutable tags, the `<version>` tag that the deploy step pins can't later be re-pointed at a different image:

```bash theme={null}
aws ecr create-repository --repository-name claude-gateway \
  --image-tag-mutability IMMUTABLE \
  --image-scanning-configuration scanOnPush=true
aws ecr get-login-password --region "$AWS_REGION" \
  | docker login --username AWS --password-stdin \
    "${ACCOUNT_ID}.dkr.ecr.${AWS_REGION}.amazonaws.com"
```

Build and push the image. The task definition below runs `linux/amd64`, so the platform must match here; for Fargate on ARM64 (Graviton), build `linux/arm64` with the `linux-arm64` binary and set `cpuArchitecture` to `ARM64` instead:

```bash theme={null}
docker build --platform=linux/amd64 \
  -t "${ACCOUNT_ID}.dkr.ecr.${AWS_REGION}.amazonaws.com/claude-gateway:<version>" .
docker push "${ACCOUNT_ID}.dkr.ecr.${AWS_REGION}.amazonaws.com/claude-gateway:<version>"
```

**7. Deploy**

> [tab] ECS Fargate
>
> Create the cluster and a log group for the gateway's stderr, which carries both its audit events and operational logs. Retention is a separate call, and without one CloudWatch keeps the logs forever; align the 90 days with your audit retention policy:
>
> ```bash theme={null}
> aws ecs create-cluster --cluster-name claude-gateway
> aws logs create-log-group --log-group-name /ecs/claude-gateway
> aws logs put-retention-policy --log-group-name /ecs/claude-gateway \
>   --retention-in-days 90
> ```
>
> Write the task definition with the secret ARNs from the Secrets Manager step:
>
> ```json claude-gateway-task.json theme={null}
> {
>   "family": "claude-gateway",
>   "networkMode": "awsvpc",
>   "requiresCompatibilities": ["FARGATE"],
>   "cpu": "1024",
>   "memory": "2048",
>   "runtimePlatform": { "cpuArchitecture": "X86_64", "operatingSystemFamily": "LINUX" },
>   "executionRoleArn": "arn:aws:iam::<account-id>:role/claude-gateway-execution",
>   "taskRoleArn": "arn:aws:iam::<account-id>:role/claude-gateway-task",
>   "containerDefinitions": [
>     {
>       "name": "gateway",
>       "image": "<account-id>.dkr.ecr.<region>.amazonaws.com/claude-gateway:<version>",
>       "portMappings": [{ "containerPort": 8080 }],
>       "secrets": [
>         { "name": "GATEWAY_JWT_SECRET",   "valueFrom": "<gateway-jwt-secret ARN>" },
>         { "name": "OIDC_CLIENT_SECRET",   "valueFrom": "<gateway-oidc-client-secret ARN>" },
>         { "name": "GATEWAY_POSTGRES_URL", "valueFrom": "<gateway-postgres-url ARN>" }
>       ],
>       "logConfiguration": {
>         "logDriver": "awslogs",
>         "options": {
>           "awslogs-group": "/ecs/claude-gateway",
>           "awslogs-region": "<region>",
>           "awslogs-stream-prefix": "gateway"
>         }
>       }
>     }
>   ]
> }
> ```
>
> Register it:
>
> ```bash theme={null}
> aws ecs register-task-definition --cli-input-json file://claude-gateway-task.json
> ```
>
> Put an internal ALB in front with a target group that health-checks the gateway. `--ip-address-type ipv4` matters: an internal dual-stack ALB publishes public-range AAAA records, which the `/login` private-network check rejects:
>
> ```bash theme={null}
> ALB_ARN="$(aws elbv2 create-load-balancer --name claude-gateway \
>   --scheme internal --type application --ip-address-type ipv4 \
>   --subnets $PRIVATE_SUBNETS --security-groups "$ALB_SG" \
>   --query 'LoadBalancers[0].LoadBalancerArn' --output text)"
>
> TG_ARN="$(aws elbv2 create-target-group --name claude-gateway \
>   --protocol HTTP --port 8080 --vpc-id "$VPC_ID" --target-type ip \
>   --health-check-path /readyz \
>   --query 'TargetGroups[0].TargetGroupArn' --output text)"
> ```
>
> Add the HTTPS listener. `--ssl-policy` pins a modern TLS floor, since omitting it falls back to the legacy `ELBSecurityPolicy-2016-08` default, which still accepts TLS 1.0/1.1.
>
> These commands also raise the ALB's idle timeout from 60 seconds to an hour, a margin above the gateway's [streaming keepalive](/docs/en/claude-apps-gateway-deploy#configure-your-load-balancer-or-ingress):
>
> ```bash theme={null}
> aws elbv2 create-listener --load-balancer-arn "$ALB_ARN" \
>   --protocol HTTPS --port 443 \
>   --ssl-policy ELBSecurityPolicy-TLS13-1-2-2021-06 \
>   --certificates CertificateArn=<your-acm-certificate-arn> \
>   --default-actions Type=forward,TargetGroupArn="$TG_ARN"
>
> aws elbv2 modify-load-balancer-attributes --load-balancer-arn "$ALB_ARN" \
>   --attributes Key=idle_timeout.timeout_seconds,Value=3600
> ```
>
> Create the service, with a deployment circuit breaker that rolls back a deployment whose tasks keep failing:
>
> ```bash theme={null}
> aws ecs create-service --cluster claude-gateway --service-name claude-gateway \
>   --task-definition claude-gateway --desired-count 1 --launch-type FARGATE \
>   --deployment-configuration "deploymentCircuitBreaker={enable=true,rollback=true}" \
>   --health-check-grace-period-seconds 60 \
>   --network-configuration "awsvpcConfiguration={subnets=[$(echo $PRIVATE_SUBNETS | tr ' ' ',')],securityGroups=[$GW_SG],assignPublicIp=DISABLED}" \
>   --load-balancers "targetGroupArn=$TG_ARN,containerName=gateway,containerPort=8080"
> ```
>
> To keep tasks passing the `GET /readyz` health check through a short database outage such as an RDS failover, set `store.readiness_grace_seconds` as described in [Outage behavior](/docs/en/claude-apps-gateway-deploy#outage-behavior).
>
> To keep Bedrock traffic off the public path, create a `bedrock-runtime` interface VPC endpoint and point the upstream's `base_url` field at it, as shown in the [Bedrock upstream reference](/docs/en/claude-apps-gateway-config#amazon-bedrock). The IdP still needs internet egress.
>
> Finish by giving developers a privately resolvable hostname: in a Route 53 private hosted zone, alias the gateway's internal DNS name to the ALB, and set `listen.public_url` to that hostname. An internal ALB's own `*.elb.amazonaws.com` name resolves to private addresses, but your ACM certificate can't cover that name, so use your own.
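>
> The alias record might look like this sketch. The file name is an assumption, the hostname is the example `public_url`, and `HostedZoneId` is the ALB's canonical hosted zone rather than your private zone:
>
> ```bash theme={null}
> # gateway-alias.json is a hypothetical file name; replace both placeholders.
> cat > gateway-alias.json <<'EOF'
> {
>   "Changes": [{
>     "Action": "UPSERT",
>     "ResourceRecordSet": {
>       "Name": "claude-gateway.internal.example.com",
>       "Type": "A",
>       "AliasTarget": {
>         "HostedZoneId": "<alb-canonical-hosted-zone-id>",
>         "DNSName": "<alb-dns-name>",
>         "EvaluateTargetHealth": false
>       }
>     }
>   }]
> }
> EOF
> ```
>
> Read both placeholder values with `aws elbv2 describe-load-balancers --load-balancer-arns "$ALB_ARN" --query 'LoadBalancers[0].[CanonicalHostedZoneId,DNSName]'`, then apply the file with `aws route53 change-resource-record-sets --hosted-zone-id <your-private-zone-id> --change-batch file://gateway-alias.json`.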
>
> Update the OAuth client's authorized redirect URI to `<public_url>/oauth/callback` before the first sign-in. After changing `public_url`, rebuild and push the image under a new tag, register a new task definition revision, and redeploy.

> [tab] EKS
>
> This track needs `kubectl` and `eksctl` installed locally, and an existing EKS cluster with an IAM OIDC provider and the AWS Load Balancer Controller installed. The cluster must be on `$VPC_ID` so pods can reach the RDS private endpoint, and the `claude-gateway-db` security group must admit the cluster's pod or node security group in place of `$GW_SG`.
>
> On EKS the gateway gets its Bedrock credentials through IRSA rather than the ECS roles. IRSA needs a role whose trust policy federates on the cluster's OIDC provider, scoped to `system:serviceaccount:claude-gateway:gateway`. `eksctl create iamserviceaccount` creates that role, attaches the policies, and annotates the Kubernetes service account with the role ARN.
>
> Turn the two policy documents from the IAM step into managed policies, then create the role:
>
> ```bash theme={null}
> BEDROCK_POLICY_ARN="$(aws iam create-policy --policy-name claude-gateway-bedrock-invoke \
>   --policy-document file://bedrock-invoke.json --query Policy.Arn --output text)"
> SECRETS_POLICY_ARN="$(aws iam create-policy --policy-name claude-gateway-secrets-read \
>   --policy-document file://secrets-read.json --query Policy.Arn --output text)"
>
> kubectl create namespace claude-gateway
> eksctl create iamserviceaccount --cluster <your-cluster> --region "$AWS_REGION" \
>   --namespace claude-gateway --name gateway --role-name claude-gateway \
>   --attach-policy-arn "$BEDROCK_POLICY_ARN" \
>   --attach-policy-arn "$SECRETS_POLICY_ARN" \
>   --approve
> ```
>
> The secrets policy is needed only when Secrets Manager is read with the pod's own identity, which is how the Secrets Store CSI driver's AWS provider works: it uses the mounting pod's service account. Drop the policy if you create the Kubernetes Secrets another way. The provider needs both of the policy's actions. It calls `DescribeSecret` when it reconciles rotated secrets, so a `GetSecretValue`-only grant mounts on the first deploy but doesn't pick up rotations.
>
> Deploy the gateway as a standard Deployment plus a Service and an Ingress, as described in [Kubernetes deployment](/docs/en/claude-apps-gateway-deploy#kubernetes), with:
>
> * `serviceAccountName: gateway`
> * `gateway.yaml` mounted from a ConfigMap and the secrets mounted at `/secrets`
> * the readiness probe pointed at `GET /readyz`
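>
> Put together, the Deployment and Service might look like this sketch. The object names, the `app: gateway` label, the `gateway-config` ConfigMap, and the `gateway-secrets` Secret are assumptions, as is mounting the config at the same `/etc/claude/gateway.yaml` path the ECS image uses:
>
> ```bash theme={null}
> # Hypothetical names: gateway, gateway-config, gateway-secrets, app=gateway.
> cat > gateway-deployment.yaml <<'EOF'
> apiVersion: apps/v1
> kind: Deployment
> metadata:
>   name: gateway
>   namespace: claude-gateway
> spec:
>   replicas: 1
>   selector:
>     matchLabels: { app: gateway }
>   template:
>     metadata:
>       labels: { app: gateway }
>     spec:
>       serviceAccountName: gateway      # the IRSA-annotated service account
>       containers:
>         - name: gateway
>           image: <account-id>.dkr.ecr.<region>.amazonaws.com/claude-gateway:<version>
>           ports:
>             - containerPort: 8080
>           readinessProbe:
>             httpGet: { path: /readyz, port: 8080 }
>           volumeMounts:
>             - name: config             # assumed config path, same as on ECS
>               mountPath: /etc/claude/gateway.yaml
>               subPath: gateway.yaml
>               readOnly: true
>             - name: secrets            # keys: jwt-secret, oidc-client-secret, postgres-url
>               mountPath: /secrets
>               readOnly: true
>       volumes:
>         - name: config
>           configMap: { name: gateway-config }
>         - name: secrets
>           secret: { secretName: gateway-secrets }
> ---
> apiVersion: v1
> kind: Service
> metadata:
>   name: gateway
>   namespace: claude-gateway
> spec:
>   selector: { app: gateway }
>   ports:
>     - port: 8080
>       targetPort: 8080
> EOF
> ```
>
> Apply it with `kubectl apply -f gateway-deployment.yaml`. A `subPath` mount doesn't receive ConfigMap updates, so restart the Deployment after a config edit.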
>
> For the front end, an Ingress managed by the AWS Load Balancer Controller provisions the internal ALB. Annotate it with:
>
> * `alb.ingress.kubernetes.io/scheme: internal` and `alb.ingress.kubernetes.io/target-type: ip`
> * `alb.ingress.kubernetes.io/ip-address-type: ipv4`, so no public-range AAAA records are published for the `/login` [private-network check](/docs/en/claude-apps-gateway#prerequisites) to reject
> * `alb.ingress.kubernetes.io/inbound-cidrs: <your-corporate-cidr>`, so the controller-managed frontend security group admits only your corporate network in place of its `0.0.0.0/0` default
> * `alb.ingress.kubernetes.io/certificate-arn` with the ACM certificate
> * `alb.ingress.kubernetes.io/ssl-policy: ELBSecurityPolicy-TLS13-1-2-2021-06`, so the listener doesn't fall back to the legacy default policy that accepts TLS 1.0 and 1.1
> * `alb.ingress.kubernetes.io/load-balancer-attributes: idle_timeout.timeout_seconds=3600`, a margin above the gateway's [streaming keepalive](/docs/en/claude-apps-gateway-deploy#configure-your-load-balancer-or-ingress)
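>
> A sketch of an Ingress carrying those annotations follows. It assumes an IngressClass named `alb` and a Service named `gateway` on port 8080, and it adds a `healthcheck-path` annotation to mirror the ECS track's `/readyz` target group check:
>
> ```bash theme={null}
> # Assumptions: IngressClass "alb", Service "gateway" on 8080, example hostname.
> cat > gateway-ingress.yaml <<'EOF'
> apiVersion: networking.k8s.io/v1
> kind: Ingress
> metadata:
>   name: gateway
>   namespace: claude-gateway
>   annotations:
>     alb.ingress.kubernetes.io/scheme: internal
>     alb.ingress.kubernetes.io/target-type: ip
>     alb.ingress.kubernetes.io/ip-address-type: ipv4
>     alb.ingress.kubernetes.io/inbound-cidrs: <your-corporate-cidr>
>     alb.ingress.kubernetes.io/certificate-arn: <your-acm-certificate-arn>
>     alb.ingress.kubernetes.io/ssl-policy: ELBSecurityPolicy-TLS13-1-2-2021-06
>     alb.ingress.kubernetes.io/load-balancer-attributes: idle_timeout.timeout_seconds=3600
>     # Added here to match the ECS track's health check.
>     alb.ingress.kubernetes.io/healthcheck-path: /readyz
> spec:
>   ingressClassName: alb
>   rules:
>     - host: claude-gateway.internal.example.com
>       http:
>         paths:
>           - path: /
>             pathType: Prefix
>             backend:
>               service:
>                 name: gateway
>                 port: { number: 8080 }
> EOF
> ```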
>
> With IRSA, the AWS SDK exchanges a projected service-account token with AWS STS. You can therefore block the EC2 instance metadata service at `169.254.169.254` for gateway pods with an egress NetworkPolicy.
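>
> NetworkPolicy rules only allow traffic, so the block is written as an allow-all rule with one exception. This sketch assumes the pods carry an `app: gateway` label, an IPv4 cluster, and a network plugin that enforces NetworkPolicy; without enforcement the policy has no effect:
>
> ```bash theme={null}
> # Assumptions: app=gateway label, IPv4, NetworkPolicy enforcement enabled.
> cat > gateway-block-imds.yaml <<'EOF'
> apiVersion: networking.k8s.io/v1
> kind: NetworkPolicy
> metadata:
>   name: gateway-block-imds
>   namespace: claude-gateway
> spec:
>   podSelector:
>     matchLabels: { app: gateway }
>   policyTypes: [Egress]
>   egress:
>     - to:
>         # Everything except the instance metadata address.
>         - ipBlock:
>             cidr: 0.0.0.0/0
>             except: [169.254.169.254/32]
>         # In-cluster pods such as cluster DNS, which some plugins don't match by ipBlock.
>         - namespaceSelector: {}
> EOF
> ```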

**8. Push the gateway URL to developer machines**

The gateway is now running, but developers can't reach it from `/login` until the gateway URL is on their machines. Deploy the full [managed settings snippet](/docs/en/claude-apps-gateway#set-the-gateway-url), with `forceLoginMethod`, `forceLoginGatewayUrl`, and the `parentSettingsBehavior: "merge"` opt-in, to each device via MDM.

## Terraform reference

The companion bundle at [`examples/gateway/aws`](https://github.com/anthropics/claude-code/tree/main/examples/gateway/aws) packages this page as code:

* **`setup.sh`** scripts the [provisioning steps](#deploy-the-gateway) for the ECS Fargate track.
* **`gateway.yaml.example`** is the configuration template from the `gateway.yaml` step, with the optional keys included but commented out. Copy it to `gateway.yaml` and replace every `REPLACE_ME` before building.
* **`Dockerfile`** builds the runtime image from the prebuilt `linux-x64` binary and copies in your filled-in `gateway.yaml` and the AWS RDS certificate bundle. The config file contains no secret values, since every credential resolves at boot through `${VAR}` expansion. A config edit therefore means a rebuild under a new tag; `setup.sh` automates this by tagging images with a hash of the file.
* **`terraform/`** provisions the same ECS Fargate scope declaratively. Run a targeted apply for the ECR repository, build and push the image, then run the full apply. The bundle's `terraform/README.md` covers the variables, remote state, and teardown.
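
If you deploy by hand on ECS, the same hash-tagging idea can drive a redeploy after a config edit. This is a sketch rather than the logic in `setup.sh`: it follows the `<version>-cfg<sha8-of-gateway.yaml>` tag format that `setup.sh` uses, the function names and `task-rendered.json` are the sketch's own, and it expects a filled-in `claude-gateway-task.json` and a current ECR login.

```bash theme={null}
# config_tag and redeploy are hypothetical names.
# On macOS, `shasum -a 256` can stand in for sha256sum.
config_tag() {
  printf '%s-cfg%s\n' "$1" "$(sha256sum "$2" | cut -c1-8)"
}

# $1 is the gateway version.
redeploy() {
  local image
  image="${ACCOUNT_ID}.dkr.ecr.${AWS_REGION}.amazonaws.com/claude-gateway:$(config_tag "$1" gateway.yaml)"
  docker build --platform=linux/amd64 -t "$image" . || return 1
  docker push "$image" || return 1
  # Swap the new image into a copy of the task definition.
  sed "s|\"image\": \"[^\"]*\"|\"image\": \"$image\"|" \
    claude-gateway-task.json > task-rendered.json
  aws ecs register-task-definition \
    --cli-input-json file://task-rendered.json > /dev/null || return 1
  # A family name without a revision selects the latest ACTIVE revision.
  aws ecs update-service --cluster claude-gateway --service claude-gateway \
    --task-definition claude-gateway
}
```

The hash covers only `gateway.yaml`. A rebuild for any other reason, such as a new certificate bundle, produces the same tag, which the immutable repository rejects, so change the version argument in that case.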

When `setup.sh` finishes, it prints the manual steps that remain. It also needs your input at these points:

* **Before the first deploy**: store the Okta OIDC client secret in Secrets Manager and create the ACM certificate. If either is missing, the script skips the ECS/ALB deploy, names the missing inputs, and prints the `create-secret` command. Create both and re-run.
* **Before you re-run it on a deployed service**: set the `DESIRED_COUNT` variable to the service's task count, or the count resets to 1.
* **After an AWS CA rotation**: delete the RDS certificate bundle from the build context and rebuild under a new tag. The script downloads the file only when it's missing.
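
To keep the task count across a re-run, you can read it from the live service first. This sketch assumes `setup.sh` takes `DESIRED_COUNT` from the environment and that the cluster and service are both named `claude-gateway`, as on this page; `rerun_setup` is a hypothetical helper name.

```bash theme={null}
# rerun_setup is a hypothetical helper name.
# Assumptions: setup.sh reads DESIRED_COUNT from the environment, and the
# cluster and service use this page's names.
rerun_setup() {
  local count
  count="$(aws ecs describe-services --cluster claude-gateway \
    --services claude-gateway \
    --query 'services[0].desiredCount' --output text)" || return 1
  # Stop unless the lookup returned a number.
  case "$count" in
    ''|*[!0-9]*) echo "could not read the current task count" >&2; return 1 ;;
  esac
  DESIRED_COUNT="$count" bash setup.sh
}
```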

Like this page, the bundle is a working example for customer-managed infrastructure rather than a supported production deployment; review and adapt it to your own environment before relying on it.

## Troubleshooting

For gateway boot and login errors, see the platform-agnostic [troubleshooting tables](/docs/en/claude-apps-gateway-deploy#troubleshooting). The entries below are specific to AWS.

| Symptom | Cause | Fix |
| - | - | - |
| CLI `/login`: `Gateway hosts must be on your organization's private network; <host> resolves to the public (or unrecognized) address <ip>` | The gateway name resolves to at least one public address. A dual-stack internal ALB publishes public-range AAAA records, and the [private-network check](/docs/en/claude-apps-gateway#prerequisites) requires every resolved address to be private | Create the ALB with `--ip-address-type ipv4`, or serve a separate internal-only DNS name with no public AAAA record |
| Every Bedrock request returns 502; log shows `Could not load credentials from any providers` | The task runs on the ECS EC2 launch type without a task role, or the pod runs on an EKS node without IRSA. Credentials then come from instance metadata, and IMDSv2's default hop limit of 1 keeps the metadata token from reaching a container. This doesn't affect the tracks on this page, because Fargate task roles and IRSA don't use instance metadata. | Prefer task roles and IRSA. Where instance credentials are unavoidable, raise the hop limit with `aws ec2 modify-instance-metadata-options --instance-id <id> --http-put-response-hop-limit 2`; the platform-agnostic [inference errors table](/docs/en/claude-apps-gateway-deploy#inference-and-telemetry-errors) covers the tradeoffs |
| Bedrock requests return `403 AccessDeniedException` | The account hasn't submitted Anthropic's one-time use case form, the automatic AWS Marketplace subscription that starts on the account's first invoke hasn't finished yet, or the task role's policy is missing the inference-profile or foundation-model ARNs | Submit the use case form from the Bedrock console's Model catalog; if it was just submitted or this is the account's first invoke, retry after a few minutes. Grant `bedrock:InvokeModel` and `bedrock:InvokeModelWithResponseStream` on both ARN families. |
| Developers see `model <id> is not available on bedrock`, and the gateway log shows `runs only through an inference profile here`. Before gateway v2.1.295, the log shows AWS's refusal, which contains `with on-demand throughput` | The gateway sent a bare foundation-model ID, which the region doesn't serve on demand | Under [`models:`](/docs/en/claude-apps-gateway-config#models), map the model to the cross-region inference profile ID for the upstream's geography, such as an `eu.` ID in an EU region |
| ECS task stops with `ResourceInitializationError` before the gateway logs anything | The execution role can't read the Secrets Manager secrets, or the private subnets have no path to Secrets Manager or ECR | Grant `secretsmanager:GetSecretValue` on the three `gateway-` secrets' ARNs to the execution role, and provide egress via the NAT gateway. Without a NAT gateway, add interface endpoints for Secrets Manager, ECR, and CloudWatch Logs (the `awslogs` driver needs it at the same stage), plus an S3 gateway endpoint |
| Gateway boot exits with a Postgres connection-timeout error | The database security group doesn't admit the gateway's security group on 5432, or the service runs outside the database's VPC | In the database's security group, allow 5432 from the gateway's security group, and run the service in the same VPC as the DB subnet group |
| Gateway boot exits with a Postgres TLS certificate verification error | The connection string sets `sslmode=verify-full` but the image doesn't trust the RDS CA bundle: the bundle wasn't copied into the image, or `NODE_EXTRA_CA_CERTS` doesn't point at it | Add the build step's two Dockerfile lines that copy the bundle and set `NODE_EXTRA_CA_CERTS`, then rebuild, push under a new tag, and redeploy |
| Streaming responses drop mid-stream after a quiet period | On a Bedrock or Claude Platform on AWS upstream, a gateway older than v2.1.229 sends nothing while the upstream is quiet, for example during extended thinking. By default, the ALB closes a connection after 60 idle seconds. | Update the gateway to v2.1.229 or later, or set the `idle_timeout.timeout_seconds` attribute to `3600`, via `modify-load-balancer-attributes` or the `load-balancer-attributes` Ingress annotation on EKS |
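
The two ALB entries in the table, public AAAA records and the idle timeout, can be checked and fixed along these lines. The function names are hypothetical, and treating only unique-local addresses (`fc00::/7`) as private is an assumption; the CLI's own private-network check may differ.

```bash theme={null}
# Hypothetical check: print the host's AAAA records outside fc00::/7.
# Counting only unique-local addresses as private is an assumption.
public_aaaa() {
  # `dig +short` also prints CNAME targets, which contain no colon.
  dig +short AAAA "$1" | grep ':' | grep -iv '^f[cd][0-9a-f][0-9a-f]:'
}

# Switch an existing dual-stack ALB to IPv4 only.
alb_ipv4_only() {
  aws elbv2 set-ip-address-type --load-balancer-arn "$1" --ip-address-type ipv4
}

# Raise the idle timeout from the 60-second default to one hour.
alb_raise_idle_timeout() {
  aws elbv2 modify-load-balancer-attributes --load-balancer-arn "$1" \
    --attributes Key=idle_timeout.timeout_seconds,Value=3600
}
```

Run `public_aaaa <host>` from a developer machine, since that is where `/login` resolves the name. On EKS, make these changes through the Ingress annotations so the controller doesn't revert them.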

## Telemetry

The gateway gives you per-developer usage metrics without any per-machine OpenTelemetry (OTEL) configuration. Claude Code emits metrics, logs, and opt-in traces over the OpenTelemetry Protocol (OTLP); [Monitoring usage](/docs/en/monitoring-usage) covers everything the CLI reports. In sessions signed in through `/login`, the CLI [stamps each export](/docs/en/monitoring-usage#standard-attributes) with the authenticated IdP identity attributes `user.id`, `user.email`, and `user.groups`, so usage rolls up per developer.

The gateway itself is an authenticated OTLP relay. When you set [`telemetry.forward_to`](/docs/en/claude-apps-gateway-config#telemetry) together with `listen.public_url`, it pushes the OTEL exporter settings to connected clients and forwards their OTLP traffic verbatim to each destination you list. By default, a destination receives metrics only. To send logs and traces too, see the [`telemetry` reference](/docs/en/claude-apps-gateway-config#telemetry). The gateway doesn't buffer, aggregate, or store telemetry, so where the data lands depends entirely on the collector's exporter configuration.

> [!NOTE]
>
> Client telemetry is off by default. Configuring `telemetry.forward_to` turns it on for connected developers, and each interactive client shows a [security approval dialog](/docs/en/claude-apps-gateway-config#what-goes-in-cli) for the pushed settings.

### Client metrics, logs, and traces

Point `telemetry.forward_to` at an OpenTelemetry collector, such as the [AWS Distro for OpenTelemetry (ADOT) collector](https://aws-otel.github.io/), and export from there to Amazon CloudWatch, Amazon Managed Service for Prometheus, or any OTLP backend.

Run the collector as its own internal service reachable over `https://`; the [`telemetry` reference](/docs/en/claude-apps-gateway-config#telemetry) covers the loopback exception and `CLAUDE_GATEWAY_ALLOW_LOOPBACK`.
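
As a starting point, here is a minimal sketch of a metrics-only collector config that terminates TLS itself and exports to CloudWatch through the `awsemf` exporter. OTLP over HTTP on port 4318, the certificate paths, the `ClaudeCode` namespace, and the function name are assumptions to adapt.

```bash theme={null}
# Hypothetical helper: print a metrics-only collector config for a region.
# The port, certificate paths, and namespace are assumptions.
collector_config() {
  local region="$1"
  cat <<EOF
receivers:
  otlp:
    protocols:
      http:
        endpoint: 0.0.0.0:4318
        tls:
          cert_file: /etc/otel/tls.crt
          key_file: /etc/otel/tls.key
processors:
  batch: {}
exporters:
  awsemf:
    region: ${region}
    namespace: ClaudeCode
service:
  pipelines:
    metrics:
      receivers: [otlp]
      processors: [batch]
      exporters: [awsemf]
EOF
}
```

Write it out with `collector_config us-east-1 > collector.yaml`. The `awsemf` exporter delivers metrics through CloudWatch Logs, so the collector's own role needs permission to write there.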

### Gateway logs

The gateway writes its audit events and operational logs to stderr. Getting them into CloudWatch differs by track:

* **ECS Fargate**: the `awslogs` driver delivers them to the `/ecs/claude-gateway` log group.
* **EKS**: install the Amazon CloudWatch Observability add-on with container log capture enabled, or a Fluent Bit DaemonSet. Pod logs don't reach CloudWatch by default, so the audit trail is lost until you install one of them.
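
A short sketch of each track, assuming AWS CLI v2. The function names are hypothetical, and the EKS helper assumes the add-on's default configuration captures container logs and that you have already granted it CloudWatch write permissions.

```bash theme={null}
# ECS Fargate: follow the gateway's log group (defaults to the last hour).
tail_gateway_logs() {
  aws logs tail /ecs/claude-gateway --since "${1:-1h}" --follow
}

# EKS: install the add-on. Assumes its defaults capture container logs
# and that its IAM permissions are already in place.
install_log_addon() {
  aws eks create-addon --cluster-name "$1" \
    --addon-name amazon-cloudwatch-observability
}
```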

## Cost attribution

The gateway signs every Bedrock request with its own principal, the ECS task role or EKS IRSA role, so by default AWS sees all of that spend under one IAM principal. There are two ways to split it in AWS's own billing data, per developer and per team, and you can use both together.

### Per developer with `assume_role`

Create a second IAM role that holds the Bedrock permissions and trusts the gateway's principal, and grant that principal `sts:AssumeRole` on it. Then set [`assume_role`](/docs/en/claude-apps-gateway-config#per-developer-aws-cost-attribution) with `session_name: email` on the Bedrock upstream. The gateway assumes that role once per developer per hour, with the session name set to the developer's email, and signs their requests with the resulting credentials. This requires a gateway running Claude Code v2.1.281 or later. The role can also be in another AWS account: see [Bedrock in another AWS account](/docs/en/claude-apps-gateway-config#bedrock-in-another-aws-account). In Terraform, add these resources next to the task role in the [Terraform bundle](#terraform-reference):

```hcl theme={null}
# The role the gateway assumes per developer; it trusts only the task role.
resource "aws_iam_role" "bedrock_user" {
  name = "claude-gateway-bedrock-user"
  assume_role_policy = jsonencode({
    Version = "2012-10-17"
    Statement = [{ Effect = "Allow", Action = "sts:AssumeRole", Principal = { AWS = aws_iam_role.task.arn } }]
  })
}

# Same Bedrock policy as the task role's.
resource "aws_iam_role_policy" "bedrock_user_invoke" {
  role   = aws_iam_role.bedrock_user.id
  policy = aws_iam_role_policy.bedrock_invoke.policy
}

# Lets the task role call sts:AssumeRole on the new role.
resource "aws_iam_role_policy" "task_assume_bedrock_user" {
  role   = aws_iam_role.task.id
  policy = jsonencode({
    Version = "2012-10-17"
    Statement = [{ Effect = "Allow", Action = "sts:AssumeRole", Resource = aws_iam_role.bedrock_user.arn }]
  })
}
```

With `assume_role` set, the gateway signs every Bedrock call with the assumed role's credentials, including the free `CountTokens` call it uses for spend metering. The gateway's principal therefore needs a Bedrock policy of its own only for an upstream without `assume_role`.

Because the gateway calls STS at request time, the private subnets need a path to `sts.<region>.amazonaws.com`. The NAT gateway from the prerequisites provides one, and so does an STS interface VPC endpoint that answers for that hostname. Each active developer costs one STS call per hour per gateway replica.
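
For subnets without a NAT gateway, the endpoint could be created roughly as follows. The function name is hypothetical, and the sketch assumes the VPC has DNS support and DNS hostnames enabled and that the security group admits 443 from the gateway.

```bash theme={null}
# Hypothetical helper: create an STS interface endpoint in the given subnets.
# Assumes the security group allows 443 from the gateway's security group.
create_sts_endpoint() {
  local region="$1" vpc="$2" sg="$3"
  shift 3   # the remaining arguments are private subnet IDs
  # Private DNS makes sts.<region>.amazonaws.com resolve to the endpoint.
  aws ec2 create-vpc-endpoint --region "$region" --vpc-id "$vpc" \
    --vpc-endpoint-type Interface \
    --service-name "com.amazonaws.${region}.sts" \
    --security-group-ids "$sg" --subnet-ids "$@" \
    --private-dns-enabled
}
```

Call it as `create_sts_endpoint <region> <vpc-id> <sg-id> <subnet-id> <subnet-id>`, with one subnet per Availability Zone.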

Each developer's requests reach AWS as the principal `arn:aws:sts::<account>:assumed-role/<role>/<email>`. To see spend per principal, use a billing export that includes IAM principal data; AWS's [IAM principal cost allocation](https://docs.aws.amazon.com/awsaccountbilling/latest/aboutv2/iam-principal-cost-allocation.html) page covers how to enable it and which billing tools show it.
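
Because the email is the last path segment of the principal ARN, a per-developer rollup is a short script. This sketch assumes you have reduced the export to headerless `principal_arn,cost` lines, which is not the export's native format; the function name and sample rows are made up.

```bash theme={null}
# Hypothetical helper: sum cost per session name for one assumed role.
# Assumes stdin holds headerless "principal_arn,cost" lines.
spend_per_developer() {
  awk -F, -v role="$1" '
    index($1, ":assumed-role/" role "/") {
      n = split($1, parts, "/")   # parts[n] is the session name (the email)
      total[parts[n]] += $2
    }
    END { for (dev in total) printf "%s %.2f\n", dev, total[dev] }
  ' | sort
}

# Made-up rows for illustration.
prefix="arn:aws:sts::123456789012:assumed-role/claude-gateway-bedrock-user"
printf '%s\n' "$prefix/a@example.com,1.25" "$prefix/b@example.com,3" "$prefix/a@example.com,0.75" |
  spend_per_developer claude-gateway-bedrock-user
# a@example.com 2.00
# b@example.com 3.00
```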

### Per team with application inference profiles

To split Bedrock spend by team, start with these steps in AWS:

1. Create one Bedrock [application inference profile](https://docs.aws.amazon.com/bedrock/latest/userguide/inference-profiles-create.html) per team and model.
2. Tag each profile with the team, and activate that tag as a cost allocation tag.
3. Allow the role that signs this upstream's Bedrock requests to invoke the `application-inference-profile/*` ARNs. That role is the gateway's principal or, if you set `assume_role`, the role it assumes.
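
These three steps can be sketched with the AWS CLI. The function names, the `team` tag key, the `<team>-<model>` profile naming, and the `invoke-team-profiles` policy name are assumptions.

```bash theme={null}
# Steps 1 and 2: create a tagged profile and print its ARN.
# source_arn is a foundation-model or cross-region inference profile ARN.
# The "team" tag key and the naming scheme are assumptions.
create_team_profile() {
  local team="$1" model="$2" source_arn="$3"
  aws bedrock create-inference-profile \
    --inference-profile-name "${team}-${model}" \
    --model-source "copyFrom=${source_arn}" \
    --tags "key=team,value=${team}" \
    --query inferenceProfileArn --output text
}

# Step 2: activate the tag key for cost allocation.
activate_team_tag() {
  aws ce update-cost-allocation-tags-status \
    --cost-allocation-tags-status TagKey=team,Status=Active
}

# Step 3: print an IAM policy that allows invoking the account's profiles.
team_profile_policy() {
  printf '{"Version":"2012-10-17","Statement":[{"Effect":"Allow","Action":["bedrock:InvokeModel","bedrock:InvokeModelWithResponseStream"],"Resource":"arn:aws:bedrock:%s:%s:application-inference-profile/*"}]}' "$1" "$2"
}

# Step 3: attach that policy inline. The policy name is hypothetical.
allow_team_profiles() {
  local role="$1" region="$2" account="$3"
  aws iam put-role-policy --role-name "$role" --policy-name invoke-team-profiles \
    --policy-document "$(team_profile_policy "$region" "$account")"
}
```

A new tag key can take some time to become available for activation, so `activate_team_tag` may need a later retry. The inline policy adds to the role's existing foundation-model permissions rather than replacing them.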

Then give each team its own model id under [`models`](/docs/en/claude-apps-gateway-config#models) in `gateway.yaml`, and pin each IdP group to its team's ids under [`managed`](/docs/en/claude-apps-gateway-config#managed):

```yaml theme={null}
models:
  # Include the served model's id, such as claude-opus-4-8, in each id so the gateway's spend meter can price it.
  - id: platform-claude-opus-4-8
    upstream_model:
      bedrock: arn:aws:bedrock:us-east-1:123456789012:application-inference-profile/abc123
  - id: data-claude-opus-4-8
    upstream_model:
      bedrock: arn:aws:bedrock:us-east-1:123456789012:application-inference-profile/def456
managed:
  policies:
    - match: {groups: [team-platform]}
      cli: {availableModels: [platform-claude-opus-4-8], enforceAvailableModels: true}
    - match: {groups: [team-data]}
      cli: {availableModels: [data-claude-opus-4-8], enforceAvailableModels: true}
    - match: {}
      cli: {availableModels: [claude-opus-4-8, claude-sonnet-4-6], enforceAvailableModels: true}
```

Tell developers in a pinned team to start Claude Code with their team's id, such as `--model platform-claude-opus-4-8`. A session started without it runs the default model, which the gateway refuses for them.
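
A small shell wrapper is one way to make the flag hard to forget. The `claude_team` name is hypothetical, and it assumes the `<team>-claude-opus-4-8` id pattern from the example config.

```bash theme={null}
# Hypothetical wrapper: start Claude Code on a team's model id.
# Assumes ids follow the <team>-claude-opus-4-8 pattern.
claude_team() {
  local team="$1"
  shift   # pass any remaining arguments through to claude
  claude --model "${team}-claude-opus-4-8" "$@"
}
```

With this in a shell profile, `claude_team platform` runs `claude --model platform-claude-opus-4-8`.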

The gateway enforces `availableModels` on every request, and AWS billing groups the spend by the tag you activated.

> [!WARNING]
>
> Without the `match: {}` catch-all, a developer who matches no policy gets every model in the catalog and can bill either team's profile.

See [How requests are priced](/docs/en/claude-apps-gateway-spend-limits#how-requests-are-priced) for how the gateway's own spend meter prices these ids.

#### Let a developer choose which team to bill

To let a developer who works for two teams choose which team each session bills, give that pair of teams an IdP group and a policy of its own.

**1. Add a group for the pair**

In your IdP, add the developer to a new group, such as `team-platform-and-data`. If they're already signed in, have them run `/login` again, or wait for the next [silent refresh](/docs/en/claude-apps-gateway-config#managed), so the gateway sees the new group.

**2. List its policy first**

Put the group's policy above the single-team policies and allow both teams' ids in it. Copy in any other settings the two team policies set.

```yaml theme={null}
managed:
  policies:
    - match: {groups: [team-platform-and-data]}
      cli: {availableModels: [platform-claude-opus-4-8, data-claude-opus-4-8], enforceAvailableModels: true}
    - match: {groups: [team-platform]}
      cli: {availableModels: [platform-claude-opus-4-8], enforceAvailableModels: true}
    - match: {groups: [team-data]}
      cli: {availableModels: [data-claude-opus-4-8], enforceAvailableModels: true}
    - match: {}
      cli: {availableModels: [claude-opus-4-8, claude-sonnet-4-6], enforceAvailableModels: true}
```

**3. Start each session on a team's id**

Have the developer pass the id of the team the work is for, such as `claude --model data-claude-opus-4-8`.

By default, the gateway applies the [first policy that matches](/docs/en/claude-apps-gateway-config#managed), so a developer who is in both team groups but not in the pair's group gets the `team-platform` policy. Their sessions on the data team's id fail with `is not in your role's availableModels allowlist`, and the error names Claude Code's default model rather than the id they typed. If you list both team groups in one policy's `groups` instead, everyone in either team can bill either team's profile.
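
To see why the order matters, the example's four policies can be modeled with a `case` statement, which also stops at the first match. This is an illustration of the rule, not the gateway's code, and `allowed_models` is a hypothetical name.

```bash theme={null}
# Hypothetical model of first-match selection; arguments are IdP group names.
# The surrounding spaces force whole-name matches.
allowed_models() {
  case " $* " in
    *" team-platform-and-data "*) echo "platform-claude-opus-4-8 data-claude-opus-4-8" ;;
    *" team-platform "*)          echo "platform-claude-opus-4-8" ;;
    *" team-data "*)              echo "data-claude-opus-4-8" ;;
    *)                            echo "claude-opus-4-8 claude-sonnet-4-6" ;;  # match: {}
  esac
}

allowed_models team-data team-platform
# platform-claude-opus-4-8
allowed_models team-data team-platform team-platform-and-data
# platform-claude-opus-4-8 data-claude-opus-4-8
```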

In the gateway's own [spend limits](/docs/en/claude-apps-gateway-spend-limits#set-a-cap), the developer has one total and one cap per period, regardless of which id a session uses. By default, the cap is the lowest of their groups' caps. To keep one team's lower cap from stopping work for the other, set a per-user cap for the developer.
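
A rough model of that default, assuming a per-user cap takes precedence over group caps; the function name and amounts are made up for illustration.

```bash theme={null}
# Hypothetical model: the per-user cap wins if set (an assumption);
# otherwise the lowest group cap applies.
effective_cap() {
  local user_cap="$1"
  shift   # the remaining arguments are the groups' caps
  if [ -n "$user_cap" ]; then
    echo "$user_cap"
  else
    printf '%s\n' "$@" | sort -n | head -n 1
  fi
}

effective_cap "" 500 200    # 200: the lower team cap covers work for both teams
effective_cap 700 500 200   # 700: the per-user cap applies
```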

## Next steps

* [Configuration reference](/docs/en/claude-apps-gateway-config): every `gateway.yaml` option, including `managed.policies` and `telemetry`
* [Deployment and operations](/docs/en/claude-apps-gateway-deploy): IdP setup, health checks, JWT secret rotation, upgrades, and the security model
* [Load-test mode](/docs/en/claude-apps-gateway-config#load_test_mode): load testing a gateway without calling a model provider
* [Claude apps gateway overview](/docs/en/claude-apps-gateway): quickstart and connecting developers
* [AWS samples for Claude apps gateway](https://github.com/aws-samples/anthropic-on-aws/tree/main/claude-apps-gateway): AWS-maintained deployment samples covering a range of customer environments