# Deploy Claude apps gateway on Google Cloud
Source: https://code.claude.com/docs/en/claude-apps-gateway-on-gcp

A worked example of running Claude apps gateway on Google Cloud: Cloud Run or GKE, Cloud SQL for PostgreSQL, Secret Manager, and service-account auth to Google Cloud's Agent Platform.

> [!NOTE]
>
> This page walks through one way to run Claude apps gateway on Google Cloud. The configuration is a working example for customer-managed infrastructure rather than a supported production deployment; use it to see how the pieces fit together before adapting it to your own environment. For the platform-agnostic requirements, see the [deployment guide](/docs/en/claude-apps-gateway-deploy).

This example provisions Claude apps gateway on Google Cloud with Google Cloud's Agent Platform as the model upstream, using either Cloud Run or GKE for compute. Google Workspace is the example identity provider (IdP), but any OpenID Connect (OIDC) compliant IdP works; only the `oidc` block changes. See [Identity provider setup](/docs/en/claude-apps-gateway-deploy#identity-provider-setup) for per-IdP details.

## What you'll build

This diagram shows how the parts of the example deployment connect:

![Diagram of Claude apps gateway on Google Cloud: Claude Code clients connect over HTTPS to the gateway (Cloud Run or GKE), which runs inside a VPC alongside a private-IP Cloud SQL database for session state. The gateway signs users in via OIDC against Google Workspace, reads config and secrets from Secret Manager, forwards model requests to Google Cloud's Agent Platform, and pulls its image from Artifact Registry at deploy.](https://mintcdn.com/claude-code/gL7ZNMqlDOLl_1GR/images/claude-gateway-gcp-architecture.svg?fit=max\&auto=format\&n=gL7ZNMqlDOLl_1GR\&q=85\&s=19b535b03213823ecdc5c446dba8e573)

The deployment has these parts:

* **Cloud Run** service or **GKE** Deployment running the gateway container
* **Artifact Registry** repository for the gateway image
* **Cloud SQL for PostgreSQL** instance, private IP only, for the gateway's [store](/docs/en/claude-apps-gateway-config#store)
* **Secret Manager** secrets for `gateway.yaml`, the JWT signing key, the OIDC client secret, and the Postgres URL
* **Service account** with `roles/aiplatform.user`, attached directly on Cloud Run or bound via Workload Identity on GKE
* **HTTPS front end** that you provide: an internal Application Load Balancer in front of Cloud Run, which this walkthrough configures the gateway for but doesn't create, or an internal **GKE Ingress** of class `gce-internal` on GKE

## Prerequisites

Have these in place before you start:

* A GCP project with billing enabled, and permission to create the [example's resources](#what-you’ll-build)
* The `gcloud` CLI, authenticated with `gcloud auth login`, plus Docker and `openssl` installed locally
* For the GKE track: `kubectl`. The GKE cluster must be on the VPC that step 4 creates, so create the cluster after that step
* Model Garden access to the Claude models you need
* A Google Workspace OAuth 2.0 web-application client with redirect URI `https://<gateway-host>/oauth/callback`; see [Identity provider setup](/docs/en/claude-apps-gateway-deploy#identity-provider-setup)
* A TLS hostname for the gateway, typically an internal DNS name pointing at the load balancer

Set the project and region once:

```bash theme={null}
export PROJECT_ID=<your-project>
export REGION=us-east5
gcloud config set project "$PROJECT_ID"
```

## Deploy the gateway

The steps below provision the deployment, mostly with `gcloud` commands. They don't create the load balancer in front of Cloud Run.

**1. Enable APIs**

Enable the service APIs the walkthrough uses:

```bash theme={null}
gcloud services enable \
  aiplatform.googleapis.com \
  artifactregistry.googleapis.com \
  sqladmin.googleapis.com \
  secretmanager.googleapis.com \
  iamcredentials.googleapis.com \
  iam.googleapis.com \
  compute.googleapis.com \
  servicenetworking.googleapis.com \
  run.googleapis.com \
  container.googleapis.com
```

**2. Create the service account and grant IAM**

Create a dedicated service account for the gateway, with permission to call Google Cloud's Agent Platform:

```bash theme={null}
gcloud iam service-accounts create claude-gateway --display-name="Claude apps gateway"
SA="claude-gateway@${PROJECT_ID}.iam.gserviceaccount.com"

gcloud projects add-iam-policy-binding "$PROJECT_ID" \
  --member="serviceAccount:${SA}" --role="roles/aiplatform.user" --condition=None
```

Then enable the Claude models for the project in Model Garden.
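
To confirm the IAM grant before moving on, a minimal sketch like the one below lists the project-level roles bound to the service account. It assumes `PROJECT_ID` and `SA` are still set in your shell; the function names are hypothetical. It doesn't check Model Garden enablement.

```bash
# Hypothetical helper: print one project-level role per line for $SA.
gateway_roles() {
  gcloud projects get-iam-policy "$PROJECT_ID" \
    --flatten="bindings[].members" \
    --filter="bindings.members:serviceAccount:${SA}" \
    --format="value(bindings.role)"
}

# Hypothetical helper: succeed only if the exact role is in that list.
has_agent_platform_role() {
  gateway_roles | grep -qxF "roles/aiplatform.user"
}
```

Run `has_agent_platform_role && echo granted`.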

**3. Build and push the image to Artifact Registry**

Build the image per the [container image requirements](/docs/en/claude-apps-gateway-deploy#container-image), using the `linux-x64` glibc binary, and push it:

```bash theme={null}
gcloud artifacts repositories create claude-gateway \
  --repository-format=docker --location="$REGION"
gcloud auth configure-docker "${REGION}-docker.pkg.dev" --quiet

# Cloud Run requires linux/amd64. --provenance=false avoids a buildx OCI
# image index that Cloud Run rejects.
docker build --platform=linux/amd64 --provenance=false \
  -t "${REGION}-docker.pkg.dev/${PROJECT_ID}/claude-gateway/gateway:<version>" .
docker push "${REGION}-docker.pkg.dev/${PROJECT_ID}/claude-gateway/gateway:<version>"
```
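
A platform mismatch otherwise surfaces only at deploy time. As a minimal sketch, you can inspect the local image first; `check_image_platform` is a hypothetical helper, and it checks only the OS and architecture, not whether the pushed manifest is an OCI image index.

```bash
# Hypothetical helper. $1: the tag of a locally built image.
check_image_platform() {
  platform="$(docker image inspect --format '{{.Os}}/{{.Architecture}}' "$1")" || return 1
  if [ "$platform" != "linux/amd64" ]; then
    echo "wrong platform: ${platform}" >&2
    return 1
  fi
  echo "ok: ${platform}"
}
```

Pass it the same tag you gave `docker build -t`.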

**4. Provision Cloud SQL for PostgreSQL**

Create a VPC, then attach the instance to it through Private Services Access so the instance has no public IP:

```bash theme={null}
VPC=cc-gateway-vpc
gcloud compute networks create "$VPC" --subnet-mode=custom
gcloud compute networks subnets create cc-gateway-subnet \
  --network="$VPC" --region="$REGION" --range=10.0.0.0/24

# Private Services Access: one-time per VPC
gcloud compute addresses create "google-managed-services-${VPC}" \
  --global --purpose=VPC_PEERING --prefix-length=16 --network="$VPC"
gcloud services vpc-peerings connect \
  --service=servicenetworking.googleapis.com \
  --ranges="google-managed-services-${VPC}" --network="$VPC"

# db-g1-small is a shared-core tier, which needs the Enterprise edition.
gcloud sql instances create claude-gateway-db \
  --database-version=POSTGRES_16 --edition=enterprise --tier=db-g1-small --region="$REGION" \
  --network="projects/${PROJECT_ID}/global/networks/${VPC}" --no-assign-ip
gcloud sql databases create claude_gateway --instance=claude-gateway-db
# A hex password needs no percent-encoding inside the Postgres URL.
PGPASS="$(openssl rand -hex 24)"
gcloud sql users create gateway --instance=claude-gateway-db --password="$PGPASS"

# With --no-assign-ip there is no public address, so this reads the private IP.
PRIVATE_IP="$(gcloud sql instances describe claude-gateway-db \
  --format='value(ipAddresses[0].ipAddress)')"
GATEWAY_POSTGRES_URL="postgres://gateway:${PGPASS}@${PRIVATE_IP}:5432/claude_gateway?sslmode=require"
```

The Cloud Run or GKE runtime must be on, or routed into, this VPC to reach the instance's private IP.
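
One way to check both halves of that requirement is sketched below. The function names are hypothetical, and `ping_db` assumes a host inside the VPC, such as a temporary VM on `cc-gateway-subnet`, with `psql` installed and `GATEWAY_POSTGRES_URL` set.

```bash
# Hypothetical helper: confirm the address used for PRIVATE_IP is private.
check_db_ip_type() {
  ip_type="$(gcloud sql instances describe claude-gateway-db \
    --format='value(ipAddresses[0].type)')" || return 1
  if [ "$ip_type" != "PRIVATE" ]; then
    echo "first address is ${ip_type}, expected PRIVATE" >&2
    return 1
  fi
}

# Hypothetical helper: run from inside the VPC (assumption: psql is installed).
ping_db() {
  psql "$GATEWAY_POSTGRES_URL" -tAc 'SELECT 1'
}
```

`check_db_ip_type` works from anywhere `gcloud` does. `ping_db` fails from a machine with no route to the private IP.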

**5. Write gateway.yaml**

The `upstreams` block points at Google Cloud's Agent Platform with `auth: {}`, so the gateway authenticates via Application Default Credentials from the runtime service account. Set the upstream's `region` field to `global`, or to a region that offers each model your developers use. See the [configuration reference](/docs/en/claude-apps-gateway-config#google-cloud-agent-platform) for field details.

Two `listen` fields describe what fronts the gateway:

* `public_url`: the external `https://` origin, required for any non-loopback bind; see the [`listen` reference](/docs/en/claude-apps-gateway-config#listen). The gateway builds the IdP `redirect_uri` and its discovery document only from this value, never from `X-Forwarded-*` headers.
* `trusted_proxies`: the front end's source ranges, plus its own IP address if it's a load balancer or an Ingress. The gateway honors `X-Forwarded-For` only when the TCP peer is in this list, then walks the chain past trusted hops to find the developer's IP. Audit events and per-IP sign-in rate limits use that IP.
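
The chain walk can be sketched as below. This is an IPv4-only illustration, not the gateway's code: it assumes the walk runs right to left and stops at the first untrusted address. The function names, `10.129.0.0/23` (proxy-only subnet), `10.0.0.10` (load balancer IP), and the sample chains are hypothetical.

```bash
# Hypothetical values for the load-balancer-plus-Cloud-Run topology.
TRUSTED_PROXIES="169.254.0.0/16 10.129.0.0/23 10.0.0.10"

# Convert a dotted IPv4 address to an integer.
ip_to_int() {
  old_ifs=$IFS; IFS=.; set -- $1; IFS=$old_ifs
  echo $(( ($1 << 24) + ($2 << 16) + ($3 << 8) + $4 ))
}

# Succeed if address $1 matches $2, a CIDR range or a single address.
in_cidr() {
  case $2 in
    */*) net=${2%/*}; bits=${2#*/} ;;
    *)   net=$2; bits=32 ;;
  esac
  host_bits=$((32 - bits))
  [ $(( $(ip_to_int "$1") >> host_bits )) -eq $(( $(ip_to_int "$net") >> host_bits )) ]
}

is_trusted() {
  for entry in $TRUSTED_PROXIES; do
    if in_cidr "$1" "$entry"; then return 0; fi
  done
  return 1
}

# $1: TCP peer, $2: X-Forwarded-For value.
# Assumption: pop entries from the right while the current hop is trusted.
client_ip() {
  candidate=$1
  chain=$(printf '%s' "$2" | tr -d ' ')
  while is_trusted "$candidate" && [ -n "$chain" ]; do
    candidate=${chain##*,}
    case $chain in
      *,*) chain=${chain%,*} ;;
      *)   chain= ;;
    esac
  done
  echo "$candidate"
}

client_ip 169.254.1.1 "203.0.113.7, 10.20.30.40, 10.0.0.10"   # 10.20.30.40
client_ip 10.20.30.99 "203.0.113.7"                           # 10.20.30.99
```

In the first call, the client-supplied `203.0.113.7` is never reached because the walk stops at the first untrusted hop. If the load balancer's IP were missing from the list, the walk would stop there instead, and every developer would share one address in audit events and rate limits.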

For a load balancer or an Ingress, [reserve an internal IP address](https://docs.cloud.google.com/vpc/docs/reserve-static-internal-ip-address) and create the front end with it, so the address in `trusted_proxies` stays stable. Don't use an external GKE Ingress of class `gce`: it provisions a public forwarding-rule address, which the `/login` [private-network check](/docs/en/claude-apps-gateway#prerequisites) rejects.
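
A minimal sketch of the two network resources such a front end needs follows. The names `claude-gateway-lb-ip` and `cc-gateway-proxy-only`, the `10.129.0.0/23` range, and the function name are assumptions; pick a range that doesn't overlap your subnets or the Private Services Access allocation, and skip the subnet if the VPC already has an active proxy-only subnet in `$REGION`.

```bash
# Hypothetical helper; resource names and the range are assumptions.
create_frontend_network() {
  # Reserve an internal address from the gateway subnet.
  gcloud compute addresses create claude-gateway-lb-ip \
    --region="$REGION" --subnet=cc-gateway-subnet || return 1

  # Proxy-only subnet: the source range of the load balancer's proxies.
  gcloud compute networks subnets create cc-gateway-proxy-only \
    --network="$VPC" --region="$REGION" --range=10.129.0.0/23 \
    --purpose=REGIONAL_MANAGED_PROXY --role=ACTIVE || return 1

  # Print the reserved address.
  gcloud compute addresses describe claude-gateway-lb-ip \
    --region="$REGION" --format='value(address)'
}
```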

Add the addresses for your front end to `trusted_proxies`:

| Front end | Add to `trusted_proxies` |
| - | - |
| Cloud Run reached directly, no load balancer | `169.254.0.0/16` |
| Internal Application Load Balancer in front of Cloud Run | `169.254.0.0/16`, your proxy-only subnet's CIDR, and the load balancer's IP address |
| GKE internal Ingress, class `gce-internal` | Your proxy-only subnet's CIDR and the Ingress's IP address |
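
To avoid copying addresses by hand, a sketch like this one looks up the values and prints the line for each row of the table. The function name and the `run-direct`, `run-ilb`, and `gke` labels are hypothetical, and it assumes the proxy-only subnet and reserved address already exist in `$REGION`.

```bash
# Hypothetical helper.
# $1: run-direct | run-ilb | gke, $2: proxy-only subnet name, $3: reserved address name
print_trusted_proxies() {
  if [ "$1" = "run-direct" ]; then
    echo "trusted_proxies: [169.254.0.0/16]"
    return 0
  fi
  cidr="$(gcloud compute networks subnets describe "$2" \
    --region="$REGION" --format='value(ipCidrRange)')" || return 1
  lb_ip="$(gcloud compute addresses describe "$3" \
    --region="$REGION" --format='value(address)')" || return 1
  case $1 in
    run-ilb) echo "trusted_proxies: [169.254.0.0/16, ${cidr}, ${lb_ip}]" ;;
    gke)     echo "trusted_proxies: [${cidr}, ${lb_ip}]" ;;
    *)       echo "unknown front end: $1" >&2; return 1 ;;
  esac
}
```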

The `gateway.yaml` below uses the values for an internal load balancer in front of Cloud Run.

```yaml gateway.yaml theme={null}
listen:
  host: 0.0.0.0
  port: 8080
  public_url: https://claude-gateway.internal.example.com
  trusted_proxies: [169.254.0.0/16, <your-proxy-only-subnet-cidr>, <your-load-balancer-ip>]

oidc:
  issuer: https://accounts.google.com
  client_id: <your-oauth-client-id>
  client_secret: ${OIDC_CLIENT_SECRET}           # GKE: ${file:/secrets/oidc-client-secret}
  allowed_email_domains: [example.com]
  # Google ignores the offline_access scope; extra_auth_params requests refresh tokens instead:
  scopes: [openid, profile, email]
  extra_auth_params: { access_type: offline, prompt: consent }

session:
  jwt_secret: ${GATEWAY_JWT_SECRET}              # GKE: ${file:/secrets/jwt-secret}

store:
  postgres_url: ${GATEWAY_POSTGRES_URL}          # GKE: ${file:/secrets/postgres-url}
  # readiness_grace_seconds: 300                 # keep passing the readiness probe
                                                 # through a Cloud SQL failover

upstreams:
  - provider: vertex
    region: <your-region>                        # one that offers your models, or global
    project_id: <your-project>
    auth: {}                                     # ADC via the runtime service account
```

> [!NOTE]
>
> Google id_tokens carry no `groups` claim. To use group-based policies in [`managed.policies`](/docs/en/claude-apps-gateway-config#managed) with Google Workspace as the IdP, configure [`oidc.google_groups`](/docs/en/claude-apps-gateway-config#oidc), which looks up each user's groups through the Admin SDK Directory API using a service account with domain-wide delegation. Without it, match on `email_domain` instead.

**6. Store secrets in Secret Manager**

Create four secrets and grant the `claude-gateway` service account `roles/secretmanager.secretAccessor` on each:

| Secret | Source |
| - | - |
| `gateway-jwt-secret` | `openssl rand -base64 32` |
| `gateway-oidc-client-secret` | Google Cloud Console → OAuth client |
| `gateway-postgres-url` | `$GATEWAY_POSTGRES_URL` from the Cloud SQL step |
| `gateway-config` | the full `gateway.yaml` from the previous step |
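
A minimal sketch of this step, assuming `SA` and `GATEWAY_POSTGRES_URL` are still set, `OIDC_CLIENT_SECRET` holds the OAuth client secret, and `gateway.yaml` is in the current directory. The function names are hypothetical, and automatic replication is an assumption; your organization may require user-managed locations.

```bash
# Hypothetical helper: create secret $1 from stdin, then grant read access on it.
put_secret() {
  # Assumption: automatic replication is allowed in this project.
  gcloud secrets create "$1" --replication-policy=automatic --data-file=- || return 1
  gcloud secrets add-iam-policy-binding "$1" \
    --member="serviceAccount:${SA}" --role="roles/secretmanager.secretAccessor"
}

create_gateway_secrets() {
  # tr and printf keep a trailing newline out of the stored values.
  openssl rand -base64 32 | tr -d '\n' | put_secret gateway-jwt-secret || return 1
  printf '%s' "$OIDC_CLIENT_SECRET" | put_secret gateway-oidc-client-secret || return 1
  printf '%s' "$GATEWAY_POSTGRES_URL" | put_secret gateway-postgres-url || return 1
  put_secret gateway-config < gateway.yaml
}
```

Run `create_gateway_secrets` once. Binding the role per secret, rather than on the project, keeps the gateway from reading unrelated secrets.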

How the secrets reach the container differs by track:

* On GKE they mount as files via the Secret Manager CSI driver, and `gateway.yaml` references `${file:/secrets/...}`.
* On Cloud Run, which can't mount multiple secrets into one directory, `gateway.yaml` mounts as a file and the other three secrets are injected as environment variables, so `gateway.yaml` references `${GATEWAY_JWT_SECRET}`, `${OIDC_CLIENT_SECRET}`, and `${GATEWAY_POSTGRES_URL}` instead.
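
Converting the Cloud Run form of the config to the GKE form can be sketched as three substitutions, using the file paths from the `# GKE:` comments in step 5. The function name and the `gateway.gke.yaml` output name are hypothetical.

```bash
# Hypothetical helper: print config file $1 with env references swapped for file references.
# Single quotes stop the shell from expanding the ${...} placeholders.
to_gke_config() {
  sed -e 's|\${OIDC_CLIENT_SECRET}|${file:/secrets/oidc-client-secret}|' \
      -e 's|\${GATEWAY_JWT_SECRET}|${file:/secrets/jwt-secret}|' \
      -e 's|\${GATEWAY_POSTGRES_URL}|${file:/secrets/postgres-url}|' \
      "$1"
}
```

Run `to_gke_config gateway.yaml > gateway.gke.yaml` and store the result as `gateway-config`. The substitution leaves `trusted_proxies` alone, so set that for your Ingress separately.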

**7. Deploy**

> [tab] Cloud Run
>
> The command below deploys the service with internal-only ingress.
>
> ```bash theme={null}
> gcloud run deploy claude-gateway \
>   --image="${REGION}-docker.pkg.dev/${PROJECT_ID}/claude-gateway/gateway:<version>" \
>   --region="$REGION" \
>   --service-account="claude-gateway@${PROJECT_ID}.iam.gserviceaccount.com" \
>   --min-instances=1 \
>   --max-instances=8 \
>   --timeout=3600 \
>   --ingress=internal \
>   --network="$VPC" --subnet=cc-gateway-subnet --vpc-egress=private-ranges-only \
>   --set-secrets=/etc/claude/gateway.yaml=gateway-config:latest,GATEWAY_JWT_SECRET=gateway-jwt-secret:latest,OIDC_CLIENT_SECRET=gateway-oidc-client-secret:latest,GATEWAY_POSTGRES_URL=gateway-postgres-url:latest \
>   --no-invoker-iam-check
> ```
>
> Direct VPC egress, set by `--network`, `--subnet`, and `--vpc-egress=private-ranges-only`, lets the service reach the Cloud SQL private IP. Traffic to public addresses, such as Google Cloud's Agent Platform endpoints and `accounts.google.com`, bypasses the VPC, so no Cloud NAT is needed.
>
> > [!NOTE]
> >
> > Each instance holds up to [`store.max_connections`](/docs/en/claude-apps-gateway-config#store) Postgres connections, five by default. Use [Size the connection pool](/docs/en/claude-apps-gateway-deploy#size-the-connection-pool) to check `--max-instances=8` against the connections your database has left for the gateway, and include the extra instances a rolling update starts.
>
> Cloud Run's invoker IAM check has to allow unauthenticated requests, because the gateway runs its own OIDC and its clients don't send a GCP token. The gateway's OIDC sign-in authenticates the request once it reaches the container, with `allowed_email_domains` gating which domains may sign in.
>
> Two flags admit unauthenticated requests:
>
> * `--no-invoker-iam-check`: disables the check with no `allUsers` binding to manage, and works under Domain Restricted Sharing
> * `--allow-unauthenticated`: grants `allUsers` the `run.invoker` role; use it if your organization doesn't allow `--no-invoker-iam-check`
>
> With either flag, keep `--ingress=internal` so the service stays limited to your corporate network.
>
> By default the Cloud Run `*.run.app` URL resolves to a public address, which the `/login` [private-network check](/docs/en/claude-apps-gateway#prerequisites) rejects. Two topologies give developers a privately resolvable hostname, and Cloud Run provisions neither for you:
>
> * **Internal Application Load Balancer**, the topology this page's `gateway.yaml` assumes: provision an internal Application Load Balancer in front of the service with an internal DNS name and certificate, and set `listen.public_url` to that hostname. The `internal` ingress setting already admits traffic from internal Application Load Balancers; `internal-and-cloud-load-balancing` additionally admits external Application Load Balancers, whose public addresses the `/login` private-network check rejects, so no topology on this page needs it.
> * **Internal-only ingress with no load balancer**: keep the deploy command as is and leave `listen.public_url` as the `*.run.app` URL, the default in the [reference assets](#terraform-reference) below. For `*.run.app` to resolve privately, your network team must already operate a Private Service Connect endpoint for Google APIs, a Cloud DNS private zone resolving `*.run.app` to it, and on-premises routing to that endpoint.
>
> Google's [private networking guide for Cloud Run](https://cloud.google.com/run/docs/securing/private-networking) covers the infrastructure both options need. Verify sign-in once the gateway is serving on a private hostname; until then, confirm the container booted from its logs in Cloud Run.
>
> Update the OAuth client's authorized redirect URI to `<public_url>/oauth/callback` before the first sign-in. Redeploy after changing `public_url`, because the gateway builds its public origin only from that setting and ignores `X-Forwarded-Host` and `X-Forwarded-Proto`. `X-Forwarded-For` is honored for client IPs only when the TCP peer is in `listen.trusted_proxies`.
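
For the Cloud Run track, the connection check against `--max-instances=8` comes down to one multiplication, sketched below. The function name is hypothetical, the eight extra instances assume a worst case where old and new revisions fully overlap, and `100` is a placeholder for the connections your database has left for the gateway.

```bash
# Hypothetical helper.
# $1: max instances, $2: store.max_connections,
# $3: extra instances during a rolling update, $4: connections left for the gateway
check_pool_budget() {
  peak=$(( ($1 + $3) * $2 ))
  echo "peak=${peak} available=$4"
  [ "$peak" -le "$4" ]
}

# Assumptions: full overlap (8 extra instances) and 100 connections available.
check_pool_budget 8 5 8 100   # peak=80 available=100
```

Steady state at the cap is 8 × 5 = 40 connections, so a database that fits the cap can still run out during a rollout.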

> [tab] GKE
>
> The cluster must be on the `$VPC` created in the Cloud SQL step so pods can reach the database's private IP. Peering another VPC to it isn't enough, because the Cloud SQL private IP is itself reached over peering and peering is non-transitive. To create a new cluster on that VPC, pass `--network="$VPC" --subnetwork=cc-gateway-subnet` to `gcloud container clusters create`.
>
> Enable Workload Identity on the cluster and its node pools, then bind the Google service account to the Kubernetes service account so pods inherit its credentials:
>
> ```bash theme={null}
> gcloud container clusters update <cluster> --region="$REGION" \
>   --workload-pool="${PROJECT_ID}.svc.id.goog"
> # On a Standard cluster, existing node pools also need GKE_METADATA;
> # Autopilot enables this by default.
> gcloud container node-pools update <pool> --cluster=<cluster> \
>   --region="$REGION" --workload-metadata=GKE_METADATA
>
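> # Point kubectl at the cluster before creating resources.
> gcloud container clusters get-credentials <cluster> --region="$REGION"
> kubectl create namespace claude-gateway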
> kubectl create serviceaccount gateway -n claude-gateway
>
> gcloud iam service-accounts add-iam-policy-binding \
>   "claude-gateway@${PROJECT_ID}.iam.gserviceaccount.com" \
>   --role roles/iam.workloadIdentityUser \
>   --member "serviceAccount:${PROJECT_ID}.svc.id.goog[claude-gateway/gateway]"
>
> kubectl annotate serviceaccount gateway -n claude-gateway \
>   iam.gke.io/gcp-service-account="claude-gateway@${PROJECT_ID}.iam.gserviceaccount.com"
> ```
>
> An internal Ingress needs a proxy-only subnet in `$REGION` on the VPC, and a firewall rule that allows traffic from that subnet to port `8080` on the gateway pods. Create both as Google's [internal Ingress guide](https://cloud.google.com/kubernetes-engine/docs/how-to/internal-load-balance-ingress) describes.
>
> Deploy the gateway as a standard Deployment plus a Service and an internal Ingress, class `gce-internal`, as described in [Kubernetes deployment](/docs/en/claude-apps-gateway-deploy#kubernetes), with:
>
> * `serviceAccountName: gateway`
> * the Secret Manager CSI driver mounting secrets at `/secrets`
> * the readiness probe pointed at `GET /readyz`
>
> Attach a BackendConfig with a raised `timeoutSec` to the gateway Service: the load balancer backend service behind GKE Ingress defaults to a 30-second timeout, which cuts off long streaming responses.
>
> Don't apply an egress NetworkPolicy that blocks `169.254.169.254` on a Workload Identity cluster; the pod must reach the metadata server for credentials.
>
> The gateway logs a boot warning that the metadata endpoint is reachable and suggests applying an egress NetworkPolicy. Under Workload Identity that warning is expected, because the pod needs the endpoint.
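
For the GKE track, the Kubernetes objects can be sketched as one manifest. It assumes the GKE Secret Manager add-on is enabled, that the image reads its config from `/etc/claude/gateway.yaml` as in the Cloud Run command, and that a reserved regional address (`claude-gateway-lb-ip`) and a TLS Secret (`gateway-tls`) exist. Those two names, the other object names, the replica count, and the 3600-second timeout are assumptions.

```bash
# Hypothetical helper. $1: the gateway image reference.
render_gke_manifest() {
  cat <<EOF
apiVersion: secrets-store.csi.x-k8s.io/v1
kind: SecretProviderClass
metadata: { name: gateway-secrets, namespace: claude-gateway }
spec:
  provider: gke   # assumption: the GKE Secret Manager add-on
  parameters:
    secrets: |
      - resourceName: "projects/${PROJECT_ID}/secrets/gateway-config/versions/latest"
        path: "gateway.yaml"
      - resourceName: "projects/${PROJECT_ID}/secrets/gateway-jwt-secret/versions/latest"
        path: "jwt-secret"
      - resourceName: "projects/${PROJECT_ID}/secrets/gateway-oidc-client-secret/versions/latest"
        path: "oidc-client-secret"
      - resourceName: "projects/${PROJECT_ID}/secrets/gateway-postgres-url/versions/latest"
        path: "postgres-url"
---
apiVersion: apps/v1
kind: Deployment
metadata: { name: gateway, namespace: claude-gateway }
spec:
  replicas: 2   # assumption
  selector: { matchLabels: { app: gateway } }
  template:
    metadata: { labels: { app: gateway } }
    spec:
      serviceAccountName: gateway
      containers:
        - name: gateway
          image: "$1"
          ports: [{ containerPort: 8080 }]
          readinessProbe:
            httpGet: { path: /readyz, port: 8080 }
          volumeMounts:
            - { name: secrets, mountPath: /secrets, readOnly: true }
            # assumption: same config path as the Cloud Run command
            - { name: secrets, mountPath: /etc/claude/gateway.yaml, subPath: gateway.yaml, readOnly: true }
      volumes:
        - name: secrets
          csi:
            driver: secrets-store-gke.csi.k8s.io
            readOnly: true
            volumeAttributes: { secretProviderClass: gateway-secrets }
---
apiVersion: cloud.google.com/v1
kind: BackendConfig
metadata: { name: gateway, namespace: claude-gateway }
spec:
  timeoutSec: 3600   # assumption: mirrors the Cloud Run timeout
  healthCheck: { type: HTTP, requestPath: /readyz, port: 8080 }
---
apiVersion: v1
kind: Service
metadata:
  name: gateway
  namespace: claude-gateway
  annotations:
    cloud.google.com/neg: '{"ingress": true}'
    cloud.google.com/backend-config: '{"default": "gateway"}'
spec:
  selector: { app: gateway }
  ports: [{ port: 80, targetPort: 8080 }]
---
apiVersion: networking.k8s.io/v1
kind: Ingress
metadata:
  name: gateway
  namespace: claude-gateway
  annotations:
    kubernetes.io/ingress.class: gce-internal
    kubernetes.io/ingress.regional-static-ip-name: claude-gateway-lb-ip   # hypothetical name
    kubernetes.io/ingress.allow-http: "false"
spec:
  tls: [{ secretName: gateway-tls }]   # hypothetical name
  defaultBackend:
    service: { name: gateway, port: { number: 80 } }
EOF
}
```

Review the output, then pipe it to `kubectl apply -f -`, passing the image tag you pushed in step 3.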

**8. Push the gateway URL to developer machines**

The gateway is now running, but developers can't reach it from `/login` until the gateway URL is on their machines. Deploy the full [managed settings snippet](/docs/en/claude-apps-gateway#set-the-gateway-url), with `forceLoginMethod`, `forceLoginGatewayUrl`, and the `parentSettingsBehavior: "merge"` opt-in, to each device via MDM.
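
Before the rollout, it can help to confirm from a developer machine that the hostname resolves privately and completes a TLS handshake. The sketch below assumes `dig` and `curl` are installed and checks for RFC 1918 and CGNAT `100.64.0.0/10` addresses, which the `/login` private-network check accepts; the [private-network prerequisite](/docs/en/claude-apps-gateway#prerequisites) lists the accepted ranges. The function names are hypothetical.

```bash
# Matches RFC 1918 and CGNAT (100.64.0.0/10) addresses.
is_private_addr() {
  case $1 in
    10.*|192.168.*|172.1[6-9].*|172.2[0-9].*|172.3[01].*) return 0 ;;
    100.6[4-9].*|100.[7-9][0-9].*|100.1[01][0-9].*|100.12[0-7].*) return 0 ;;
    *) return 1 ;;
  esac
}

# Hypothetical helper. $1: gateway hostname, without the scheme.
check_gateway_host() {
  # Keep only IPv4 answers; dig +short also prints CNAME targets.
  addrs="$(dig +short A "$1" | grep -E '^[0-9.]+$')" || { echo "no A record for $1" >&2; return 1; }
  for addr in $addrs; do
    is_private_addr "$addr" || { echo "not an RFC 1918 or CGNAT address: ${addr}" >&2; return 1; }
  done
  # Any HTTP status code shows that routing and TLS both work.
  curl -sS -o /dev/null -w '%{http_code}\n' "https://$1/"
}
```

For example, run `check_gateway_host claude-gateway.internal.example.com` with your own hostname.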

## Terraform reference

The [reference deployment assets](https://github.com/anthropics/claude-code/tree/main/examples/gateway/gcp) automate the Cloud Run track on this page; the config and image assets apply to both tracks:

* `setup.sh`: an idempotent `gcloud` provisioner that walks the full Cloud Run path, from enabling APIs through the first deploy
* `terraform/`: the same deployment as infrastructure-as-code. For a greenfield deploy, run a targeted apply to create the Artifact Registry repo, build and push the image, then run a full apply
* `gateway.yaml.example` and a `Dockerfile` for the distroless runtime image
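
The greenfield Terraform order can be sketched as below. The function name is hypothetical, and the sketch assumes you run it from the assets directory with the `Dockerfile`, have set the module's variables, and have configured Docker auth for Artifact Registry. Look up the repository's resource address in `terraform/` and pass it in.

```bash
# Hypothetical helper.
# $1: Terraform address of the Artifact Registry repository, $2: image tag
greenfield_apply() {
  terraform -chdir=terraform init || return 1
  # The repository must exist before the image can be pushed.
  terraform -chdir=terraform apply -target="$1" || return 1
  docker build --platform=linux/amd64 --provenance=false -t "$2" . || return 1
  docker push "$2" || return 1
  # The image must exist before Cloud Run can start a revision from it.
  terraform -chdir=terraform apply
}
```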

Like the deploy command on this page, the assets default Cloud Run ingress to `internal` and don't create a load balancer. Unlike that command, they default to an `allUsers` `run.invoker` grant rather than `--no-invoker-iam-check`.

The assets are provided as working examples, not as a supported production artifact; review and adapt them to your environment.

## Troubleshooting

For gateway boot and login errors, see the platform-agnostic [troubleshooting tables](/docs/en/claude-apps-gateway-deploy#troubleshooting). The entries below are specific to Google Cloud.

| Symptom | Cause | Fix |
| - | - | - |
| Cloud Run returns `403 Forbidden` before reaching the container | The invoker IAM check is still enabled | Deploy with `--no-invoker-iam-check`, or grant `allUsers` the `run.invoker` role with `--allow-unauthenticated` |
| `--no-invoker-iam-check` rejected with `invoker_iam_disabled is not currently available` | Blocked by `constraints/run.managed.requireInvokerIam` | Use `--allow-unauthenticated`. If Domain Restricted Sharing via `constraints/iam.allowedPolicyMemberDomains` blocks that too, use the GKE track, which exposes the gateway at the network layer with no `allUsers` binding. |
| `Container manifest type … must support amd64/linux` at deploy | Image was built on a non-amd64 host, or buildx emitted an OCI image index | Build with `--platform=linux/amd64 --provenance=false` |
| Gateway boot exits with a Postgres connection-timeout error on Cloud Run | Service isn't attached to the VPC, or Cloud SQL has no private IP on that VPC | Deploy with `--network` and `--subnet` for Direct VPC egress, and create the Cloud SQL instance with `--no-assign-ip` and `--network` pointing at the same VPC |
| Google Cloud's Agent Platform requests return `403 PERMISSION_DENIED` | Runtime isn't using the `claude-gateway` service account, or the model isn't enabled in Model Garden for the project | Set `--service-account` on Cloud Run or bind Workload Identity on GKE, and enable each Claude model in Model Garden |
| Streaming responses cut off after a fixed duration | Front-end request timeout: the load balancer backend service behind GKE Ingress defaults to 30 seconds and Cloud Run to 300 seconds | Attach a BackendConfig with a raised `timeoutSec` on GKE, or deploy with `--timeout=3600` on Cloud Run |
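
For the Cloud Run rows, a first pass can be sketched as below: print the runtime service account and request timeout, then read recent logs. The function name, the one-hour window, and the 50-entry limit are assumptions.

```bash
# Hypothetical helper: show the settings and logs behind common Cloud Run failures.
diagnose_cloud_run() {
  for field in spec.template.spec.serviceAccountName spec.template.spec.timeoutSeconds; do
    value="$(gcloud run services describe claude-gateway \
      --region="$REGION" --format="value(${field})")" || return 1
    printf '%s: %s\n' "$field" "$value"
  done
  # Assumption: the last hour and 50 entries cover the failing boot.
  gcloud logging read \
    'resource.type="cloud_run_revision" AND resource.labels.service_name="claude-gateway"' \
    --freshness=1h --limit=50
}
```

A service account other than `claude-gateway` points to the `403 PERMISSION_DENIED` row, and a timeout of `300` points to the streaming row.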

## Next steps

* [Configuration reference](/docs/en/claude-apps-gateway-config): every `gateway.yaml` option, including `managed.policies` and `telemetry`
* [Deployment and operations](/docs/en/claude-apps-gateway-deploy): IdP setup, health checks, JWT secret rotation, upgrades, and the security model
* [Load-test mode](/docs/en/claude-apps-gateway-config#load_test_mode): load testing a gateway without calling a model provider
* [Claude apps gateway overview](/docs/en/claude-apps-gateway): quickstart and connecting developers