# Claude apps gateway spend limits
Source: https://code.claude.com/docs/en/claude-apps-gateway-spend-limits

Cap each developer's spend through the Claude apps gateway by day, week, or month. Set limits with an Admin API; the gateway enforces them live.

Spend limits cap how much each developer can spend through your [Claude apps gateway](/docs/en/claude-apps-gateway) in a given day, week, or month. When a developer passes their cap, the gateway returns `429` on their subsequent requests until an admin raises the cap or the cap resets. A reset doesn't lift a \$0 cap. Use spend limits to put a ceiling on a credential everyone shares, set for one developer, a group, or the whole organization.

By default, a Claude apps gateway forwards all inference through one shared upstream credential, so your provider's bill attributes everything to that credential, not to individual developers. On Amazon Bedrock, you can use [per-developer AWS cost attribution](/docs/en/claude-apps-gateway-config#per-developer-aws-cost-attribution) to attribute costs to individual developers instead.

## Set a cap

To cap spend, add the [`admin:`](/docs/en/claude-apps-gateway-config#admin) block to `gateway.yaml` and restart the gateway. It then serves an admin API at `/v1/organizations/spend_limits` and enforces caps live on inference requests. To create or update a cap, send a `POST` request to that endpoint with `{scope, amount, period}`.

This request sets an org-wide default of \$500 per month for every developer:

```bash theme={null}
# "amount" is a string of USD cents: "50000" is $500.00
curl -sS https://claude-gateway.internal.example.com/v1/organizations/spend_limits \
  -H "x-api-key: $GATEWAY_ADMIN_WRITE_KEY" \
  -H "Content-Type: application/json" \
  -d '{"scope": {"type": "organization"}, "amount": "50000", "period": "monthly"}'
```

This request adds a \$100-per-day cap for each member of the `contractors` group. Because it covers a different period, it applies alongside the monthly default:

```bash theme={null}
# "10000" cents is $100.00 per member per day
curl -sS https://claude-gateway.internal.example.com/v1/organizations/spend_limits \
  -H "x-api-key: $GATEWAY_ADMIN_WRITE_KEY" \
  -H "Content-Type: application/json" \
  -d '{"scope": {"type": "rbac_group", "rbac_group_id": "contractors"}, "amount": "10000", "period": "daily"}'
```

The request body takes these fields:

| Field | Values | Description |
| - | - | - |
| `scope.type` | `user`, `rbac_group`, `organization` | `user` targets one developer by their OpenID Connect (OIDC) `sub`, the stable user ID your identity provider assigns; pass it as `scope.user_id`. `rbac_group` targets an [IdP group](/docs/en/claude-apps-gateway-config#managed) by name; pass it as `scope.rbac_group_id`. `organization` is the org-wide default. The gateway accepts all three; Anthropic's public `POST` is user-only today. |
| `amount` | Whole-number string of USD cents, or `null` | `null` is unlimited. `"0"` is a zero cap, which blocks every request. |
| `period` | `daily`, `weekly`, `monthly` | A scope can hold one cap per period, and the gateway enforces each cap independently: a developer who is over any of them is blocked. |
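
The `user` scope follows the same pattern. This minimal sketch wraps the request in a hypothetical `set_user_cap` function that converts whole dollars to the cents string. It assumes the `sub` contains no quotes or backslashes, because it builds the JSON body by string interpolation:

```bash
# Hypothetical helper, not part of the gateway.
# Usage: set_user_cap <oidc-sub> <whole-dollars> <daily|weekly|monthly>
set_user_cap() {
  local sub="$1" period="$3"
  local cents=$(( $2 * 100 ))  # the API takes whole USD cents as a string

  # Assumption: $sub needs no JSON escaping
  curl -sS https://claude-gateway.internal.example.com/v1/organizations/spend_limits \
    -H "x-api-key: $GATEWAY_ADMIN_WRITE_KEY" \
    -H "Content-Type: application/json" \
    -d "{\"scope\": {\"type\": \"user\", \"user_id\": \"$sub\"}, \"amount\": \"$cents\", \"period\": \"$period\"}"
}
```

For example, `set_user_cap robin-0001 250 weekly` sends an `amount` of `"25000"`, and `set_user_cap robin-0001 0 daily` sends `"0"`, which blocks every request from that developer.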

A group or organization cap is a per-seat default that each member inherits. To give a whole group one monthly budget, [set a pooled budget](/docs/en/claude-apps-gateway-config#pooled-budget-order). Pooled budgets require v2.1.316 or later on each gateway replica.

For each period, a developer's effective cap resolves in this order:

1. A per-user override
2. The most restrictive of their group caps, or the least restrictive if you set [`admin.group_limit_mode: max`](/docs/en/claude-apps-gateway-config#admin)
3. The org default
4. Unlimited
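
The order above can be sketched for a single period as follows. The `effective_cap` function, the `default` label for the default mode, and `-` for "no cap set" are the sketch's own names, not the gateway's code. The sketch leaves out `null` amounts and pooled budgets:

```bash
# Hypothetical helper. Amounts are in cents; "-" means no cap at that scope.
# Usage: effective_cap <default|max> <user_cap> <org_cap> [group_cap ...]
effective_cap() {
  local mode="$1" user="$2" org="$3"
  shift 3  # the remaining arguments are the developer's group caps

  if [ "$user" != "-" ]; then        # 1. a per-user override wins
    echo "$user"
  elif [ "$#" -gt 0 ]; then          # 2. then the group caps
    if [ "$mode" = "max" ]; then
      printf '%s\n' "$@" | sort -n | tail -n 1   # least restrictive
    else
      printf '%s\n' "$@" | sort -rn | tail -n 1  # most restrictive
    fi
  elif [ "$org" != "-" ]; then       # 3. then the org default
    echo "$org"
  else                               # 4. otherwise no cap
    echo "unlimited"
  fi
}

effective_cap default - 50000 20000 30000      # → 20000
effective_cap max - 50000 20000 30000          # → 30000
effective_cap default 90000 50000 20000 30000  # → 90000
```

The first level that has a cap decides the result, so a per-user override applies even when it's higher than the group and org caps.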

### Authenticate to the admin API

Send one of these credentials:

* An `x-api-key` header matching a key in [`admin.write_keys`](/docs/en/claude-apps-gateway-config#admin) for full access, or in `admin.read_keys` for `GET`-only access. Each key carries an `id` that appears in the audit log as `admin-key:<id>`, so give Terraform, CI, and every other automation its own key.
* A gateway bearer token whose `groups` claim includes one of [`admin.admin_groups`](/docs/en/claude-apps-gateway-config#admin). The token grants full access and appears in the audit log as `oidc:<sub>`, so prefer it for human admins.
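
This sketch lists the configured caps with each credential type. The function names and the `GATEWAY_ADMIN_READ_KEY` and `GATEWAY_TOKEN` variables are placeholders, and it assumes the gateway accepts the token in the standard `Authorization: Bearer` header:

```bash
caps_url="https://claude-gateway.internal.example.com/v1/organizations/spend_limits"

# Hypothetical helper for automation: a read key is enough for GET requests
list_caps_with_key() {
  curl -sS "$caps_url" -H "x-api-key: $GATEWAY_ADMIN_READ_KEY"
}

# Hypothetical helper for a human admin
# Assumption: the token goes in the standard Authorization header
list_caps_with_token() {
  curl -sS "$caps_url" -H "Authorization: Bearer $GATEWAY_TOKEN"
}
```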

## How enforcement works

When a developer is over any cap, their `/v1/messages` requests fail with:

* **Status**: `429`
* **Error type**: `billing_error`
* **Header**: `x-should-retry: false`

Caps reset at 00:00 UTC. Weekly caps reset on Monday, and monthly caps on the first of the month.

For a cap above `"0"`, the error message gives the UTC date that the cap resets. If you set [`admin.blocked_message`](/docs/en/claude-apps-gateway-config#admin), the gateway appends it, as in this example:

```text theme={null}
spend limit reached · resets Dec 1 · request an increase at https://go.example.com/claude-limits
```

For a `"0"` cap, which a reset doesn't lift, the message has no date. When a developer exceeds several caps at once, the message describes the cap that resets last. The response also carries a `retry-after` header with the seconds until that cap's period ends.
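
Because daily and weekly periods end on fixed UTC boundaries, you can work out the wait from a Unix timestamp. The hypothetical `seconds_until_reset` function sketches that arithmetic and isn't the gateway's code. It omits monthly caps, which need a calendar lookup:

```bash
# Hypothetical helper.
# Usage: seconds_until_reset <daily|weekly> <unix-timestamp>
seconds_until_reset() {
  local period="$1" now="$2"
  case "$period" in
    daily)
      # Time left until the next 00:00 UTC
      echo $(( 86400 - now % 86400 )) ;;
    weekly)
      # The Unix epoch fell on a Thursday; adding 3 days aligns weeks to Monday
      echo $(( 604800 - (now + 3 * 86400) % 604800 )) ;;
    *)
      echo "unsupported period: $period" >&2
      return 1 ;;
  esac
}

# 1704110400 is Monday 2024-01-01 12:00 UTC
seconds_until_reset daily 1704110400   # → 43200
seconds_until_reset weekly 1704110400  # → 561600
```

Pass `"$(date +%s)"` as the timestamp to use the current time. In a real client, prefer the `retry-after` value when the response carries one.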

Before v2.1.319 on the gateway server, the message named the period and reset time, such as `spend limit reached (daily; resets 2026-08-08 00:00 UTC)`. Before v2.1.225, the message was `spend limit reached` with no period, reset time, or `retry-after` header.

### How requests are priced

After each response, a usage meter reads the token counts and adds the cost to the daily, weekly, and monthly counters. The amounts are USD estimates; for billing, reconcile against your provider's usage reporting.

The meter picks each request's rates in this order:

1. A matching [`pricing.overrides`](/docs/en/claude-apps-gateway-config#pricing) row for the upstream that served the request. Requires v2.1.227 or later.
2. List price for the upstream model ID, the string the gateway sends to the provider, when the Claude Code cost table recognizes it. The table accepts Anthropic, Amazon Bedrock, Google Cloud's Agent Platform, and Microsoft Foundry ID forms.
3. List price for the [`models[].id`](/docs/en/claude-apps-gateway-config#models) you mapped to that upstream ID, for upstream strings that carry no model name, such as an Amazon Bedrock application-inference-profile ARN or a Microsoft Foundry deployment name. Requires v2.1.218 or later.
4. The unknown-model tier of \$5/\$25 per million input/output tokens, so an ID the meter can't place is never free. The gateway warns at boot and once per ID at runtime when it uses this tier.

Whichever rate applies, the meter then multiplies the amount by [`pricing.multiplier`](/docs/en/claude-apps-gateway-config#pricing), default `1`. Requires a gateway server running Claude Code v2.1.227 or later.

When a streamed response ends without the upstream's final token counts, the meter estimates the output at about four characters per token.
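
The arithmetic can be sketched as follows, using the unknown-model tier as the rate. Both function names and the token counts are illustrative. The sketch ignores cache tokens:

```bash
# Hypothetical helper. Rates are USD per million tokens.
# Usage: estimate_cents <input> <output> <input_rate> <output_rate> [multiplier]
estimate_cents() {
  awk -v i="$1" -v o="$2" -v ri="$3" -v ro="$4" -v m="${5:-1}" \
    'BEGIN { printf "%.2f\n", (i * ri + o * ro) / 1000000 * m * 100 }'
}

# Hypothetical fallback for a stream with no final counts: about 4 characters per token
estimate_output_tokens() {
  echo $(( $1 / 4 ))
}

estimate_cents 100000 20000 5 25      # → 100.00
estimate_cents 100000 20000 5 25 1.2  # → 120.00
estimate_cents 100000 "$(estimate_output_tokens 8000)" 5 25  # → 55.00
```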

#### Long-prompt rates

The list price for [Claude Haiku 5.5](https://platform.claude.com/docs/en/models/haiku-5-5/overview) has a [higher rate for prompts over a token threshold](/docs/en/model-config#haiku-5-5-context-window-and-pricing). When Haiku 5.5 serves a request whose prompt exceeds the threshold, a gateway server running Claude Code v2.1.293 or later prices the whole request at that rate. The meter counts input tokens, cache reads, and cache writes toward that threshold.

If one of your `pricing.overrides` rows matches the request, that row's rates apply at any prompt length, unless the row sets [`long_prompt`](/docs/en/claude-apps-gateway-config#pricing).
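
This sketch shows which rate applies under those rules. The `rate_tier` function and its output labels are hypothetical, and `1000` is a placeholder, not the real threshold. It doesn't model an override row that sets `long_prompt`:

```bash
# Hypothetical helper.
# Usage: rate_tier <threshold> <input> <cache_reads> <cache_writes> [override]
rate_tier() {
  local threshold="$1"
  local prompt=$(( $2 + $3 + $4 ))  # all three token types count toward the threshold

  if [ "${5:-}" = "override" ]; then
    echo "override"  # a matching row without long_prompt applies at any length
  elif [ "$prompt" -gt "$threshold" ]; then
    echo "long"      # the higher rate prices the whole request
  else
    echo "standard"
  fi
}

# 1000 is a placeholder threshold
rate_tier 1000 200 700 100           # → standard
rate_tier 1000 200 700 150           # → long
rate_tier 1000 200 700 150 override  # → override
```

A request with few new input tokens can still cross the threshold when most of its prompt comes from the cache.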

### Postgres availability

The gateway's spend check queries Postgres with a two-second timeout. You choose what happens to a request when the store is unreachable or times out:

* **Fail open, the default**: the request proceeds, the gateway logs warnings, and the response omits the `anthropic-ratelimit-unified-*` headers
* **Fail closed**: set [`enforcement.fail_closed_on_error: true`](/docs/en/claude-apps-gateway-config#enforcement) to return a `429 billing_error` with the message `spend limit unavailable` and no period, reset time, or `retry-after` header

Failing open helps only while your load balancer or orchestrator still routes traffic to the gateway. See [Outage behavior](/docs/en/claude-apps-gateway-deploy#outage-behavior) for `store.readiness_grace_seconds`, which keeps replicas passing their readiness check through a short outage.
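
When the gateway fails closed, a store outage and a reached cap both return `429 billing_error`, and a monitoring script can tell them apart by message. This sketch uses a hypothetical `classify_response` function with made-up labels:

```bash
# Hypothetical helper.
# Usage: classify_response <http-status> <error-message>
classify_response() {
  local code="$1" message="$2"
  if [ "$code" != "429" ]; then
    echo "not-blocked"
    return 0
  fi
  case "$message" in
    *"spend limit unavailable"*) echo "store-unavailable" ;;
    *"spend limit reached"*)     echo "cap-reached" ;;
    *)                           echo "other-429" ;;
  esac
}

classify_response 429 "spend limit unavailable"  # → store-unavailable
classify_response 429 "spend limit reached"      # → cap-reached
```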

### Usage warnings in Claude Code

Claude Code warns a developer when they pass 75% of their most-consumed cap, and again when they pass 95%. When the gateway blocks a request, Claude Code shows the gateway's `429` message, including your `admin.blocked_message`. Claude Code also shows the cap in `/usage` and passes it to the developer's [status line](/docs/en/statusline#spend-limit-fields) script.

Each display needs a minimum Claude Code version on the developer's machine and on the gateway server:

| What the developer sees | Developer's machine | Gateway server |
| :- | :- | :- |
| Usage warnings at 75% and 95% | v2.1.225 or later | v2.1.225 or later |
| A **Spend limit** bar in `/usage` with the percentage of their cap used and when it resets, and a `rate_limits.spend_limit` object in the status line input | v2.1.251 or later | v2.1.225 or later |
| Their estimated spend and the cap in US dollars in the **Spend limit** bar, such as "\$271.40 / \$500.00 spent this month", and the same amounts plus the cap's period in the status line input | v2.1.284 or later | v2.1.284 or later |
| On a gateway with an [`admin:`](/docs/en/claude-apps-gateway-config#admin) block, when no cap applies to them, their estimated spend under **Spend (UTC)** in `/usage`, such as "\$13.06 today · \$80.76 this week · \$272.06 this month" | v2.1.319 or later | v2.1.319 or later |

The warnings and the percentage come from the `anthropic-ratelimit-unified-*` headers, which the gateway adds to each successful `/v1/messages` response for a developer who has a cap. The spend a developer sees is the gateway's own [estimate](#how-requests-are-priced), the same figure it enforces the cap with.
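
Claude Code takes the percentage from those headers, but the rule is easy to reproduce from spend and cap amounts. This sketch, with a hypothetical `warning_level` function and illustrative amounts, picks the most-consumed cap and applies the two thresholds. It assumes every cap is above zero:

```bash
# Hypothetical helper. Pass one <spent> <cap> pair, in cents, for each period.
# Assumption: every cap is above zero
warning_level() {
  awk 'BEGIN {
    top = 0
    for (i = 1; i < ARGC; i += 2) {
      used = ARGV[i] / ARGV[i + 1] * 100
      if (used > top) top = used  # keep the most-consumed cap
    }
    if (top > 95) level = "second warning"
    else if (top > 75) level = "first warning"
    else level = "no warning"
    printf "%.1f%% %s\n", top, level
  }' "$@"
}

warning_level 27140 50000             # → 54.3% no warning
warning_level 8000 10000 27140 50000  # → 80.0% first warning
```

In the second call, the first cap is 80% used, so it triggers the warning even though the other cap is only about half used.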

Claude Code reads the dollar amounts with a separate request to the gateway, which it sends even if you set `CLAUDE_CODE_DISABLE_NONESSENTIAL_TRAFFIC` on developers' machines. Before v2.1.295, Claude Code skipped that request when the variable was set, and `/usage` and the status line showed the percentage and the reset date, with no dollar amounts.

## Admin API reference

This table lists the admin endpoints that a Claude apps gateway serves:

| Method and path | Description |
| - | - |
| `GET /v1/organizations/spend_limits` | List configured caps, optionally filtered to one `scope_type` of `organization`, `rbac_group`, or `user`. Query: `?limit=&after_id=&before_id=&scope_type=`. |
| `POST /v1/organizations/spend_limits` | Create or update a cap for `{scope, period}`. |
| `GET /v1/organizations/spend_limits/{id}` | Fetch one cap by its `spl_`-prefixed ID. |
| `DELETE /v1/organizations/spend_limits/{id}` | Delete one cap. Returns `{type: "spend_limit_deleted", id}`. |
| `GET /v1/organizations/spend_limits/effective` | Resolved cap and to-date spend per principal per period. |
| `GET /v1/organizations/spend_limits/audit` | Admin mutation trail, newest-first. Query: `?limit=&after_id=`. |
| `GET /v1/organizations/analytics/cost` | Cost report: spend in USD cents for a range of up to 31 days from the required `starting_at` timestamp. For a row per developer or group, set `group_by[]` to `actor` or `rbac_group_id`. A developer in several groups counts in each group's row. Query: `?starting_at=&ending_at=&time_bucket_width=&group_by[]=&actor_ids[]=&rbac_group_ids[]=&order_by=&order=&limit=&page=`. Requires gateway v2.1.317 or later. |
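
As an example, this sketch requests the cost report with one row per group. The `cost_by_group` function and the `GATEWAY_ADMIN_READ_KEY` variable are placeholders, and the RFC 3339 timestamp format is an assumption:

```bash
# Hypothetical helper.
# Usage: cost_by_group <starting_at> <ending_at>, at most 31 days apart
# Assumption: timestamps are RFC 3339, such as 2026-11-01T00:00:00Z
cost_by_group() {
  # -G sends the data as a query string; -g turns off URL globbing of [ and ]
  curl -sS -g -G https://claude-gateway.internal.example.com/v1/organizations/analytics/cost \
    -H "x-api-key: $GATEWAY_ADMIN_READ_KEY" \
    --data-urlencode "starting_at=$1" \
    --data-urlencode "ending_at=$2" \
    --data-urlencode "group_by[]=rbac_group_id"
}
```

Because a developer in several groups counts in each group's row, the rows can add up to more than the total spend.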

Conventions mirror Anthropic's [Admin API](https://platform.claude.com/docs/en/manage-claude/admin-api):

* Cap amounts as whole-number strings of USD cents; `POST` rejects any other `currency` with `400`
* The `{type: "error", error: {type, message}, request_id}` error envelope
* A `request-id` response header on admin responses, success or error; error bodies also carry it as `request_id`

Every mutation writes a before/after row to `admin_audit` in the same transaction, attributed to `admin-key:<id>` or `oidc:<sub>`.

The gateway doesn't serve Anthropic's `spend_limit_increase_requests` endpoints.

### `/effective`

`GET /v1/organizations/spend_limits/effective` returns Anthropic's `SpendSummary` schema: each row is a principal for a period, with the resolved cap, period-to-date spend, and an `actor` object. Gateway-specific differences:

* `user_id` is the OIDC `sub`.
* `actor.name` and `actor.email_address` are `null` until the principal's first inference request through the gateway. The gateway has no user directory; it records last-seen values from each user's own session JWT.
* Each row also carries a `groups` array, the principal's last-seen IdP groups.
* Without a `user_ids[]` filter, it lists principals with recorded spend, because the gateway can't enumerate all org members.

The `/effective` endpoint accepts these query parameters:

| Query parameter | Description |
| - | - |
| `user_ids[]` | Repeatable. Filter to specific principals by OIDC `sub`. |
| `period[]` | Repeatable. Filter to `daily`, `weekly`, or `monthly` rows. |
| `sort` | `spend_desc` lists top spenders first. Requires exactly one `period[]`. |
| `q` | Case-insensitive substring filter over the OIDC `sub`, last-seen email, and last-seen display name. |
| `limit` / `page` | Page size, 1–1000 with a default of 20, and the opaque cursor from the previous response's `next_page`. |

> [!WARNING]
>
> `q=`, `user_ids[]=`, `page=`, and the cost report's `actor_ids[]=` travel in `GET` query strings, so any fronting proxy or load balancer that logs full URLs captures them in its access logs. A `page=` token contains the last row's identifying values as base64url. If your PII log policy is strict, scrub these parameters from those logs.
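
This sketch combines `period[]`, `sort`, and `limit` to list the top spenders for one period. The `top_spenders` function, its default of 10 rows, and the `GATEWAY_ADMIN_READ_KEY` variable are placeholders:

```bash
# Hypothetical helper.
# Usage: top_spenders <daily|weekly|monthly> [row-count]
top_spenders() {
  # sort=spend_desc requires exactly one period[] value
  curl -sS -g -G https://claude-gateway.internal.example.com/v1/organizations/spend_limits/effective \
    -H "x-api-key: $GATEWAY_ADMIN_READ_KEY" \
    --data-urlencode "period[]=$1" \
    --data-urlencode "sort=spend_desc" \
    --data-urlencode "limit=${2:-10}"
}
```

For example, `top_spenders monthly 5` requests the five highest month-to-date rows.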

### `/audit`

The `/audit` endpoint returns the spend-limit mutation trail: who changed which cap, with before/after snapshots, newest-first.

### Pagination

Each list endpoint takes its own cursor. To get another page:

* **`/spend_limits`**: pass an `spl_…` ID as either the `after_id` or the `before_id` parameter. Results are ordered by creation.
* **`/effective`**: pass the previous response's `next_page` token as the `page` parameter.
* **`/audit`**: pass the numeric `id` of the last event on the previous page as the `after_id` parameter.

The `limit` parameter sets a page size from 1 to 1000. The default is 100 on `/audit` and 20 on the other two.
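
This sketch walks every page of `/effective`. The `fetch_all_effective` function and the `GATEWAY_ADMIN_READ_KEY` variable are placeholders, and it assumes `next_page` is `null` or absent on the last page:

```bash
# Hypothetical helper: prints the body of each /effective page in turn
fetch_all_effective() {
  local page="" body
  while :; do
    # Add the page parameter only after the first request
    body=$(curl -sSf -G \
      https://claude-gateway.internal.example.com/v1/organizations/spend_limits/effective \
      -H "x-api-key: $GATEWAY_ADMIN_READ_KEY" \
      --data-urlencode "limit=1000" \
      ${page:+--data-urlencode "page=$page"}) || return 1
    printf '%s\n' "$body"

    # Assumption: next_page is null or absent on the last page, so nothing matches
    page=$(printf '%s\n' "$body" |
      sed -n 's/.*"next_page"[[:space:]]*:[[:space:]]*"\([^"]*\)".*/\1/p')
    [ -n "$page" ] || break
  done
}
```

The `sed` match keeps the sketch free of dependencies. A JSON parser such as `jq` is a sturdier choice for production scripts.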

## Log spend by group

To see what each team or project spends, pick a group that your IdP sends for its members, and set that group in their Claude Code settings. The gateway then logs that group with the tokens and cost of their requests. Caps, pooled budgets, and routing stay as they are.

Before you start, upgrade each gateway replica to Claude Code v2.1.327 or later. Developers' machines also need v2.1.327 or later.

**1. Set `billing_group_tag` on the gateway**

In the [`admin:`](/docs/en/claude-apps-gateway-config#admin) block of `gateway.yaml`, set the `billing_group_tag` key to a short label such as `team`, and redeploy. The label stays between Claude Code and the gateway.

```yaml gateway.yaml theme={null}
admin:
  billing_group_tag: team
```

If this is the first `admin:` block in `gateway.yaml`, [spend tracking](#how-enforcement-works) also turns on when you redeploy, and developers see their spend in [`/usage`](#usage-warnings-in-claude-code).

**2. Have developers sign in again**

Have developers run `/login` to pick up the change, or wait up to [`session.ttl_hours`](/docs/en/claude-apps-gateway-config#session) for their sign-ins to renew.

**3. Set the group in Claude Code**

At any [settings level](/docs/en/settings#settings-precedence), set the [`attributionProject`](/docs/en/settings-reference#usage-through-a-claude-apps-gateway) key to the group. Spell it as your IdP sends it, letter case included. If Microsoft Entra ID sends group [Object IDs](/docs/en/claude-apps-gateway-deploy#configure-microsoft-entra-id), set the group's Object ID.

This repository settings file names the `payments` group and applies once the developer [trusts the folder](/docs/en/permissions#project-allow-rules-and-workspace-trust):

```json .claude/settings.json theme={null}
{
  "attributionProject": "payments"
}
```

**4. Total the cost for each group**

In the gateway's [audit log](/docs/en/claude-apps-gateway-deploy#logs), find the `spend.metered` event for each request that counts toward spend:

```json theme={null}
{"ts":"2026-11-12T12:42:56.799Z","evt":"spend.metered","request_id":"d4be8cb3-143f-430c-9898-bbe6c7129127","sub":"robin-0001","billing_group":"payments","model":"claude-opus-4-7","input_tokens":100000,"output_tokens":20000,"cache_read_input_tokens":0,"cache_creation_input_tokens":0,"cents":100}
```

Add up the `cents` field, the gateway's [estimate](#how-requests-are-priced) of the cost in US cents, for each `billing_group` value. Keep the events in your log pipeline, because the gateway doesn't store them.
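
This sketch totals the events from standard input and prints dollars per group. The `total_by_group` function and the sample events are made up, and it assumes one compact JSON event per line, as in the sample event for this step:

```bash
# Hypothetical helper: reads audit log lines on stdin, prints "<group> <USD>"
# Assumption: one compact JSON event per line
total_by_group() {
  awk '
    /"evt":"spend\.metered"/ {
      group = "(none)"
      # Drop the 17-character key prefix and the closing quote
      if (match($0, /"billing_group":"[^"]*"/))
        group = substr($0, RSTART + 17, RLENGTH - 18)
      # Drop the 8-character key prefix
      if (match($0, /"cents":[0-9.]+/))
        total[group] += substr($0, RSTART + 8, RLENGTH - 8)
    }
    END { for (g in total) printf "%s %.2f\n", g, total[g] / 100 }
  ' | sort
}

# Made-up events, trimmed to the fields the function reads
total_by_group <<'EOF'
{"evt":"spend.metered","billing_group":"payments","cents":100}
{"evt":"spend.metered","billing_group":"payments","cents":250}
{"evt":"spend.metered","billing_group":"search","cents":40}
EOF
# → payments 3.50
# → search 0.40
```

Events with no `billing_group` field collect under `(none)`, so unattributed spend stays visible.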

To set the group from the gateway, serve the `attributionProject` key in a gateway [policy](/docs/en/claude-apps-gateway-config#managed). If you create a policy for this, it can replace a developer's [current policy](/docs/en/claude-apps-gateway-config#apply-every-matching-policy) or [endpoint-managed settings](/docs/en/managed-settings#how-claude-code-combines-managed-sources).

To include Claude Desktop's Code tab in a group's total, first meet the conditions in [Apply `code` settings in the Code tab](/docs/en/claude-apps-gateway-config#apply-code-settings-in-the-code-tab). Then put a setting, such as `attributionProject`, under a gateway policy's `code` key. In the same edit, [rename every `cli` block to `code`](/docs/en/claude-apps-gateway-config#choose-cli-or-code) so the gateway can start. Spend from Cowork, Chat, and other Code tab sessions can be missing from the total.

### Fix spend missing from a group's total

If a developer's spend is missing from their group's total, find their `spend.metered` events with no `billing_group` field and check those for a `billing_group_ignored` field:

* **`billing_group_ignored: true`**: your IdP didn't send the group that the request named. Compare the developer's `attributionProject` value with the `groups` array that the [admin API](#authenticate-to-the-admin-api)'s [`/effective`](#%2Feffective) endpoint returns for them.

  Microsoft Entra ID omits groups for a developer in more than 200 groups. Have Entra [send fewer groups](https://learn.microsoft.com/en-us/security/zero-trust/develop/configure-tokens-group-claims-app-roles#group-overages) and [keep the ones that your settings name](/docs/en/claude-apps-gateway-deploy#request-headers-too-large-after-sign-in).
* **No `billing_group_ignored` field**: check that the developer has set `attributionProject`, runs v2.1.327 or later, and trusts the repository's folder. If they signed in before you set `billing_group_tag`, have them run `/login`. If the developer uses Claude Desktop's Code tab, check the conditions in [Apply `code` settings in the Code tab](/docs/en/claude-apps-gateway-config#apply-code-settings-in-the-code-tab).

Ignore events from Claude Code's usage-limits check, which runs at times such as startup. These events have no group and show at most one output token.
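
This sketch sorts one developer's ungrouped events into the two cases. The `unattributed_events` function and its labels are hypothetical. It assumes one compact JSON event per line, and it treats any unflagged event with at most one output token as the usage-limits check, which is a heuristic:

```bash
# Hypothetical helper: reads audit log lines on stdin
# Usage: unattributed_events <oidc-sub>
unattributed_events() {
  awk -v who="\"sub\":\"$1\"" '
    /"evt":"spend\.metered"/ && index($0, who) && !/"billing_group":/ {
      if ($0 ~ /"billing_group_ignored":true/)
        print "ignored: " $0   # the IdP did not send the named group
      else if ($0 !~ /"output_tokens":[01][,}]/)
        print "not-set: " $0   # heuristic: skips the usage-limits check
    }
  '
}
```

Lines labeled `ignored` point to a mismatch with the IdP groups, and lines labeled `not-set` point to the developer's settings, version, folder trust, or sign-in.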

## Data lifecycle

The Claude apps gateway keeps these spend-related tables, and an hourly sweep enforces the retention windows:

| Table | Contents | Retention |
| - | - | - |
| `spend` | Per-principal period-to-date counters in cents | [`admin.spend_retention_months`](/docs/en/claude-apps-gateway-config#admin), default 13 |
| `spend_limits` | The configured caps and pooled budgets | Until deleted via the API |
| `admin_audit` | The mutation trail | [`admin.audit_retention_days`](/docs/en/claude-apps-gateway-config#admin), default 365 |
| `principal_emails` | Each principal's last-seen email, display name, and IdP groups. Contains PII. | [`admin.identity_retention_days`](/docs/en/claude-apps-gateway-config#admin) since last activity, default 90 |
| `principal_groups` | From gateway v2.1.317, the IdP groups in each principal's tokens, by UTC day. Contains PII. | [`admin.identity_retention_days`](/docs/en/claude-apps-gateway-config#admin) from the row's day, default 90 |
| `pooled_spend` | From gateway v2.1.316, each group's monthly spend against its pooled budget, in cents. | [`admin.spend_retention_months`](/docs/en/claude-apps-gateway-config#admin), default 13 |

When a developer leaves, delete any per-user cap via `DELETE /v1/organizations/spend_limits/{id}`; their spend and identity rows age out on the retention windows listed in this section.
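
A developer can have one cap per period, so there may be up to three to remove. In this sketch, both function names are hypothetical. You list the per-user caps, note the `spl_` IDs that belong to the developer, and pass those IDs to the delete function:

```bash
caps_url="https://claude-gateway.internal.example.com/v1/organizations/spend_limits"

# Hypothetical helper: lists up to 1000 per-user caps
list_user_caps() {
  curl -sS -G "$caps_url" \
    -H "x-api-key: $GATEWAY_ADMIN_WRITE_KEY" \
    --data-urlencode "scope_type=user" \
    --data-urlencode "limit=1000"
}

# Hypothetical helper: deletes each cap ID passed as an argument
delete_caps() {
  local id
  for id in "$@"; do
    curl -sS -X DELETE "$caps_url/$id" -H "x-api-key: $GATEWAY_ADMIN_WRITE_KEY"
    echo  # separate the responses
  done
}
```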

## Related

* [`admin` and `enforcement` configuration](/docs/en/claude-apps-gateway-config#admin): enabling the admin API and tuning retention
* [Deployment guide](/docs/en/claude-apps-gateway-deploy#postgres): Postgres schema and backup guidance