# Claude Code with Claude Models on Google Cloud (Anthropic managed)
Source: https://code.claude.com/docs/en/claude-models-on-google-cloud-anthropic-managed

Configure Claude Code to use the Claude API that Anthropic runs through your Google Cloud project, with Google Cloud credentials, IAM, and Marketplace billing.

Claude Models on Google Cloud (Anthropic managed) is the Claude API, run by Anthropic and reached through your Google Cloud project. To use it from Claude Code, sign in to Google Cloud and set three environment variables. To use it in the **Code** tab of the Claude Desktop app, follow the [Claude Desktop setup guide](https://claude.com/docs/third-party/claude-desktop/google-cloud-anthropic-managed).

> [!NOTE]
>
> Google Cloud also offers Claude through Google Cloud's Agent Platform, formerly Vertex AI, which Google manages. If you use Agent Platform, follow [Claude Code on Google Cloud's Agent Platform](/docs/en/google-vertex-ai) instead. To find out which one you use, see [Which offering are you using?](https://platform.claude.com/docs/en/build-with-claude/claude-models-on-google-cloud/overview#which-offering-are-you-using)

## Prerequisites

Before you start, make sure you have the following:

* [Claude Code](/docs/en/setup#install-claude-code) v2.1.307 or later
* A Google Cloud project where the [account setup](https://platform.claude.com/docs/en/build-with-claude/claude-models-on-google-cloud/anthropic-managed#set-up-your-account) is complete
* The `roles/claude.user` [IAM role](https://platform.claude.com/docs/en/build-with-claude/claude-models-on-google-cloud/anthropic-managed#iam-roles) on that project, for each Google account or service account that runs Claude Code
* Your project ID and your [workspace ID](https://platform.claude.com/docs/en/build-with-claude/claude-models-on-google-cloud/anthropic-managed#find-your-workspace-id), which starts with `wrkspc_`
* The [gcloud CLI](https://cloud.google.com/sdk/docs/install), if you sign in with a Google account rather than with a service account key file
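
You can check two of these prerequisites, the Claude Code version and the workspace ID prefix, from your shell. The following is a minimal sketch. The function names are hypothetical, and it assumes that the first word of the `claude --version` output is a version number such as `2.1.307`.

```bash
# Hypothetical helper: succeeds when version $1 is at least version $2.
# Sorts both versions numerically by field and checks that $2 comes first.
version_at_least() {
  [ "$(printf '%s\n%s\n' "$1" "$2" | sort -t. -k1,1n -k2,2n -k3,3n | head -n 1)" = "$2" ]
}

# Hypothetical helper: checks the Claude Code version and the workspace ID in $1.
check_prerequisites() {
  failed=0

  # Assumption: the first word of `claude --version` is the version number.
  installed="$(claude --version | awk 'NR == 1 {print $1}')"
  if ! version_at_least "$installed" "2.1.307"; then
    echo "Claude Code 2.1.307 or later is required (found: ${installed:-none})" >&2
    failed=1
  fi

  # Checks only the prefix, not whether the workspace exists.
  case "$1" in
    wrkspc_*) ;;
    *) echo "The workspace ID should start with wrkspc_" >&2; failed=1 ;;
  esac

  return "$failed"
}
```

For example, run `check_prerequisites wrkspc_01ABCDEFGHIJKLMN` with your own workspace ID. The function prints nothing when both checks pass.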

## Set up Claude Code

To connect Claude Code to your Google Cloud project, follow these steps:

**1. Create Application Default Credentials**

> **Google account**
>
> Run this command in your shell, and sign in with the Google account that has the `roles/claude.user` role:
>
> ```bash
> gcloud auth application-default login
> ```
>
> If `GOOGLE_APPLICATION_CREDENTIALS` is set, unset it. While that variable is set, Claude Code uses the file it names and ignores the credentials that the command saves.

> **Service account key file**
>
> In the shell or CI job that runs Claude Code, set `GOOGLE_APPLICATION_CREDENTIALS` to the path of a [service account key file](https://docs.cloud.google.com/iam/docs/keys-create-delete). For other credential sources, see [how to authenticate](https://platform.claude.com/docs/en/build-with-claude/claude-models-on-google-cloud/anthropic-managed#authentication).
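
If you switch between the two credential sources, you can wrap each one in a shell function. This is a minimal sketch, and both function names are hypothetical.

```bash
# Hypothetical helper: sign in with a Google account.
use_google_account() {
  # While this variable is set, Claude Code ignores the credentials gcloud saves.
  unset GOOGLE_APPLICATION_CREDENTIALS
  gcloud auth application-default login
}

# Hypothetical helper: use the service account key file at the path in $1.
use_service_account_key() {
  if [ ! -r "$1" ]; then
    echo "Can't read key file: $1" >&2
    return 1
  fi
  export GOOGLE_APPLICATION_CREDENTIALS="$1"
}
```

`unset` and `export` affect only the current shell and the processes it starts. If your shell profile sets `GOOGLE_APPLICATION_CREDENTIALS`, the variable comes back in each new shell until you remove it there.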

**2. Add the variables to your settings**

Add three variables to the `env` block of your [user settings file](/docs/en/settings), `~/.claude/settings.json`. If the file doesn't exist, create it with this content:

```json
{
  "env": {
    "CLAUDE_CODE_USE_ANTHROPIC_GOOGLE_CLOUD": "1",
    "ANTHROPIC_GOOGLE_CLOUD_PROJECT": "my-project-id",
    "ANTHROPIC_GOOGLE_CLOUD_WORKSPACE_ID": "wrkspc_01ABCDEFGHIJKLMN"
  }
}
```

Replace `my-project-id` and the `wrkspc_` value with your own project ID and [workspace ID](https://platform.claude.com/docs/en/build-with-claude/claude-models-on-google-cloud/anthropic-managed#find-your-workspace-id).

To configure a single shell or a CI job instead, set the same three variables in that environment.
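
For example, in a POSIX-style shell such as bash, the equivalent setup might look like this sketch. The project and workspace IDs are the same placeholders as in the settings file.

```bash
# Send model requests to Claude Models on Google Cloud (Anthropic managed).
export CLAUDE_CODE_USE_ANTHROPIC_GOOGLE_CLOUD=1

# Placeholders: replace both values with your own IDs.
export ANTHROPIC_GOOGLE_CLOUD_PROJECT="my-project-id"
export ANTHROPIC_GOOGLE_CLOUD_WORKSPACE_ID="wrkspc_01ABCDEFGHIJKLMN"
```

Start `claude` from the same shell so that it inherits the variables.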

**3. Check the provider**

Run `claude` in your shell, then run `/status` at the Claude Code prompt. In a CI job, run [`claude auth status --text`](/docs/en/cli-reference) instead. Confirm that the `API provider` line contains `on Google Cloud`.

**4. Send a test prompt**

If the `API provider` line contains `on Google Cloud`, send a prompt, or run `claude -p "hello"` in a CI job. A reply confirms that your credentials and IAM role work.

If you don't see `on Google Cloud`, or Claude Code shows an error, [troubleshoot the provider setup](#troubleshooting).
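
In a CI job, you can combine steps 3 and 4 into one check. This is a minimal sketch with a hypothetical function name. It assumes that `claude auth status --text` prints the `API provider` label and its value on one line, and that `claude -p` exits with a nonzero status when the request fails.

```bash
# Hypothetical helper: check the provider, then send a test prompt.
verify_provider() {
  # Assumption: the label and its value appear on the same line.
  if ! claude auth status --text | grep 'API provider.*on Google Cloud' >/dev/null; then
    echo "The API provider line doesn't contain 'on Google Cloud'" >&2
    return 1
  fi

  # Assumption: a failed request gives a nonzero exit status,
  # which becomes this function's exit status.
  claude -p "hello"
}
```

Call `verify_provider` early in the job, so that a provider or credential problem stops the job before the main task starts.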

### Set up Claude Code for a team

Put the `env` block from step 2 of [Set up Claude Code](#set-up-claude-code) in a [managed settings](/docs/en/managed-settings) file on each developer's machine. Grant each developer the `roles/claude.user` role on the project, and have each one run `gcloud auth application-default login` on their own machine.
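
To grant the role to several developers at once, a project admin could loop over their accounts. This sketch uses the general-purpose `gcloud projects add-iam-policy-binding` command, which is an assumption, so compare it with the grant command in the service's own documentation. The function name is hypothetical.

```bash
# Hypothetical helper: grant roles/claude.user on project $1 to each remaining email.
grant_claude_user() {
  project="$1"
  shift
  for email in "$@"; do
    # Assumption: the standard project-level IAM binding command applies to this role.
    # --condition=None adds the binding without an IAM condition.
    gcloud projects add-iam-policy-binding "$project" \
      --member="user:${email}" \
      --role="roles/claude.user" \
      --condition=None || return 1
  done
}
```

For example, `grant_claude_user my-project-id alice@example.com bob@example.com` grants the role to two placeholder accounts and stops at the first failure.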

## Pin model versions

If you deploy to a team, [pin the model IDs](/docs/en/model-config#pin-models-for-third-party-deployments) so that a Claude Code update doesn't move everyone to a newer model at once. Add these variables to the same `env` block as the three variables from [Set up Claude Code](#set-up-claude-code):

```json
{
  "env": {
    "ANTHROPIC_DEFAULT_OPUS_MODEL": "claude-opus-5-5",
    "ANTHROPIC_DEFAULT_SONNET_MODEL": "claude-sonnet-5-5",
    "ANTHROPIC_DEFAULT_FABLE_MODEL": "claude-fable-5-1",
    "ANTHROPIC_DEFAULT_HAIKU_MODEL": "claude-haiku-4-5-20251001"
  }
}
```

Replace the example values with the Claude API model IDs you want from [Models overview](https://platform.claude.com/docs/en/about-claude/models/overview).
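
The provider variables and the model pins belong in a single `env` object. As a sketch of the combined result, this hypothetical function prints the merged settings for a given project ID and workspace ID, with the example model IDs from this section.

```bash
# Hypothetical helper: print one env block with provider variables and model pins.
# $1 is the project ID and $2 is the workspace ID. Neither value is JSON-escaped.
print_team_settings() {
  cat <<EOF
{
  "env": {
    "CLAUDE_CODE_USE_ANTHROPIC_GOOGLE_CLOUD": "1",
    "ANTHROPIC_GOOGLE_CLOUD_PROJECT": "$1",
    "ANTHROPIC_GOOGLE_CLOUD_WORKSPACE_ID": "$2",
    "ANTHROPIC_DEFAULT_OPUS_MODEL": "claude-opus-5-5",
    "ANTHROPIC_DEFAULT_SONNET_MODEL": "claude-sonnet-5-5",
    "ANTHROPIC_DEFAULT_FABLE_MODEL": "claude-fable-5-1",
    "ANTHROPIC_DEFAULT_HAIKU_MODEL": "claude-haiku-4-5-20251001"
  }
}
EOF
}
```

The function writes to standard output rather than to a settings file, so you can review the result without overwriting settings you already have.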

## Environment variables

This table lists the environment variables for this provider:

| Variable | Required | Description |
| - | - | - |
| `CLAUDE_CODE_USE_ANTHROPIC_GOOGLE_CLOUD` | Yes | Set to `1` to send model requests to Claude Models on Google Cloud (Anthropic managed) |
| `ANTHROPIC_GOOGLE_CLOUD_WORKSPACE_ID` | Yes, unless you set `ANTHROPIC_GOOGLE_CLOUD_BASE_URL` | Your workspace ID |
| `ANTHROPIC_GOOGLE_CLOUD_PROJECT` | Recommended | Your Google Cloud project ID. Without it, Claude Code uses `GOOGLE_CLOUD_PROJECT` |
| `ANTHROPIC_GOOGLE_CLOUD_LOCATION` | No | The [location](https://platform.claude.com/docs/en/build-with-claude/claude-models-on-google-cloud/anthropic-managed#project-location-and-workspace-resolution) in the request URL. Defaults to `global` |
| `ANTHROPIC_GOOGLE_CLOUD_BASE_URL` | No | Replaces the base URL that Claude Code builds from the project, location, and workspace ID, for example with the address of an [LLM gateway](/docs/en/llm-gateway). Claude Code appends the API path, such as `/v1/messages` |
| `CLAUDE_CODE_SKIP_ANTHROPIC_GOOGLE_CLOUD_AUTH` | No | Set to `1` when a gateway attaches the Google credentials itself, so that Claude Code sends no Google access token |
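
For example, a gateway setup might combine these variables as in the following sketch. The gateway URL is a hypothetical placeholder, and the sketch assumes that your gateway attaches the Google credentials itself.

```bash
export CLAUDE_CODE_USE_ANTHROPIC_GOOGLE_CLOUD=1

# Hypothetical gateway address. Leave off the API path, because Claude Code appends it.
export ANTHROPIC_GOOGLE_CLOUD_BASE_URL="https://llm-gateway.example.com"

# Assumption: the gateway adds the Google credentials, so Claude Code sends no access token.
export CLAUDE_CODE_SKIP_ANTHROPIC_GOOGLE_CLOUD_AUTH=1
```

With these values, a request to the `/v1/messages` path goes to `https://llm-gateway.example.com/v1/messages`. The sketch omits `ANTHROPIC_GOOGLE_CLOUD_WORKSPACE_ID` because it isn't required when the base URL is set.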

## Claude Code features that aren't available

Features you can't use with Claude Models on Google Cloud (Anthropic managed) include:

* [Fast mode](/docs/en/fast-mode#use-fast-mode-on-claude-models-on-google-cloud-anthropic-managed) in the Code tab of [Claude Desktop](/docs/en/desktop)
* [Remote Control](/docs/en/remote-control) and [cloud sessions](/docs/en/claude-code-on-the-web)
* [MCP connectors from claude.ai](/docs/en/mcp#use-mcp-servers-from-claude-ai)
* [Channels](/docs/en/channels)
* The [`/design-sync` and `/import` commands](/docs/en/commands#all-commands)
* [Server-managed settings](/docs/en/server-managed-settings). To enforce settings for your team, use [managed settings](/docs/en/managed-settings) on each machine instead

To see other features that are unavailable or partially supported, select the **Google Cloud (Anthropic managed)** tab in the [feature availability summary](/docs/en/feature-availability#summary-by-provider).

## Auto mode checks

By default, in [auto mode](/docs/en/permission-modes#eliminate-prompts-with-auto-mode), Claude Code asks Claude Models on Google Cloud (Anthropic managed) to check Claude's actions before they run. For what happens in a session without the checks, see [Server-side classifier review](/docs/en/permission-modes#server-side-classifier-review).

To confirm the checks are running for the main conversation, use the test that matches how you connect:

* **Directly**: on Claude Code v2.1.319 or later, send a prompt in auto mode and wait for the reply. Then run `/status` and look for `Enabled` in the **Auto mode server** row.
* **Through a gateway or proxy**: follow [Debug auto mode checks](/docs/en/llm-gateway-protocol#debug-auto-mode-checks).

## Troubleshooting

If Claude Code asks you to log in, or the `API provider` line in `/status` doesn't contain `on Google Cloud`:

* Make sure `CLAUDE_CODE_USE_ANTHROPIC_GOOGLE_CLOUD` is `1`
* Make sure `claude --version` prints 2.1.307 or later
* Remove `CLAUDE_CODE_USE_BEDROCK`, `CLAUDE_CODE_USE_FOUNDRY`, and `CLAUDE_CODE_USE_ANTHROPIC_AWS` from your shell and your [settings files](/docs/en/settings#find-or-create-your-settings-files)

`CLAUDE_CODE_USE_VERTEX` can stay set. After you change a variable, restart Claude Code. If `/status` doesn't show the change, see [A value you set is ignored](/docs/en/settings#a-value-you-set-is-ignored).
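
To find the variables you need to remove, you can search your shell environment and a settings file. This is a minimal sketch with a hypothetical function name. It matches variable names as plain text and checks one settings file at a time, by default your user settings file.

```bash
# Hypothetical helper: report provider variables that should be removed.
# $1 is an optional settings file path. Returns 1 if it finds any.
find_conflicting_providers() {
  settings_file="${1:-$HOME/.claude/settings.json}"
  found=0

  for name in CLAUDE_CODE_USE_BEDROCK CLAUDE_CODE_USE_FOUNDRY CLAUDE_CODE_USE_ANTHROPIC_AWS; do
    # printenv succeeds only for variables exported to the environment.
    if printenv "$name" >/dev/null; then
      echo "$name is set in this shell"
      found=1
    fi

    # Plain text match on the quoted key, not a JSON parse.
    if [ -f "$settings_file" ] && grep -q "\"$name\"" "$settings_file"; then
      echo "$name is set in $settings_file"
      found=1
    fi
  done

  return "$found"
}
```

Run the function once for each of your settings files, passing the path as the argument.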

### `No workspace ID found`

Set `ANTHROPIC_GOOGLE_CLOUD_WORKSPACE_ID` to your [workspace ID](https://platform.claude.com/docs/en/build-with-claude/claude-models-on-google-cloud/anthropic-managed#find-your-workspace-id), then restart Claude Code. Ignore the `workspaceId` constructor option that the message mentions. It's for developers who call Anthropic's SDK from their own code.

### `No project was given`

Set `ANTHROPIC_GOOGLE_CLOUD_PROJECT` to your Google Cloud project ID, then restart Claude Code.

### `Could not load Google Cloud credentials`

Repeat step 1 of [Set up Claude Code](#set-up-claude-code). If you use a service account key file, use a new key.

### `Google Cloud credentials expired or invalid`

If the message tells you to refresh your Google Cloud credentials, repeat step 1 of [Set up Claude Code](#set-up-claude-code). With a service account key file, use a new key.
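
To test the refreshed credentials outside Claude Code, you can ask the gcloud CLI for an access token. This sketch uses a hypothetical function name and assumes that gcloud finds the same Application Default Credentials that Claude Code uses.

```bash
# Hypothetical helper: check that Application Default Credentials can produce a token.
check_credentials() {
  if [ -n "${GOOGLE_APPLICATION_CREDENTIALS:-}" ]; then
    echo "Using the file named by GOOGLE_APPLICATION_CREDENTIALS"
  else
    echo "GOOGLE_APPLICATION_CREDENTIALS isn't set"
  fi

  # Assumption: gcloud and Claude Code resolve the same credentials.
  # Discard the token so that it doesn't appear in the terminal or CI logs.
  if gcloud auth application-default print-access-token >/dev/null; then
    echo "Got an access token"
  else
    echo "Couldn't get an access token" >&2
    return 1
  fi
}
```

A token shows that the credentials are valid. It doesn't show that the account has an IAM role on your project.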

### `Google Cloud authentication failed`

Follow the steps for [`Google Cloud credentials expired or invalid`](#google-cloud-credentials-expired-or-invalid). If that doesn't clear the error:

* **Project**: in `/status`, make sure the `GCP project` line names your project. If it names another project, or there's no such line, follow [`No project was given`](#no-project-was-given)
* **Workspace**: in `/status`, make sure the `Workspace ID` line shows your workspace ID. If it shows a different ID, follow [`No workspace ID found`](#no-workspace-id-found)
* **IAM role**: make sure the Google account or service account that runs Claude Code has `roles/claude.user` or `roles/claude.admin` on the project in the `GCP project` line. To grant the role, use [the service's grant command](https://platform.claude.com/docs/en/build-with-claude/claude-models-on-google-cloud/anthropic-managed#before-making-api-calls), or ask a project admin to grant it
* **Service**: make sure the `claude.googleapis.com` service is enabled on the project in the `GCP project` line. To enable it, follow [the service's account setup steps](https://platform.claude.com/docs/en/build-with-claude/claude-models-on-google-cloud/anthropic-managed#set-up-your-account), or ask a project admin to enable it
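
You can run the IAM role and service checks with general-purpose gcloud commands. This is a minimal sketch with hypothetical function names. It assumes that you have permission to read the project's IAM policy and enabled services.

```bash
# Hypothetical helper: succeeds when member $2 has a Claude role on project $1.
# $2 includes its prefix, such as user:alice@example.com (a placeholder).
has_claude_role() {
  gcloud projects get-iam-policy "$1" \
    --flatten="bindings[].members" \
    --filter="bindings.members:$2" \
    --format="value(bindings.role)" |
    grep -Ex 'roles/claude\.(user|admin)' >/dev/null
}

# Hypothetical helper: succeeds when claude.googleapis.com is enabled on project $1.
claude_service_enabled() {
  gcloud services list --enabled --project="$1" --format="value(config.name)" |
    grep -Fx 'claude.googleapis.com' >/dev/null
}
```

For example, run `has_claude_role my-project-id user:alice@example.com && echo "Role found"`. The role check sees only bindings made directly to that member on the project, so it misses roles granted through a group or inherited from a folder or organization.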

## Related resources

* [Claude Models on Google Cloud (Anthropic managed)](https://platform.claude.com/docs/en/build-with-claude/claude-models-on-google-cloud/anthropic-managed): account setup, IAM roles, billing, data retention, and feature support
* [Enterprise deployment overview](/docs/en/third-party-integrations): the other ways to deploy Claude Code, and proxy and gateway setup
* [Model configuration](/docs/en/model-config): model aliases, pinning a model version, and restricting which models users can select