# Claude Code on Claude Platform on AWS
Source: https://code.claude.com/docs/en/claude-platform-on-aws

Configure Claude Code to use the Anthropic-operated Claude API with AWS authentication, IAM access control, and AWS Marketplace billing.

Claude Platform on AWS is the Anthropic-operated Claude API with AWS authentication, IAM access control, and AWS Marketplace billing. Requests reach Anthropic's API directly, so you can use the same models and API features as the [Claude API](https://platform.claude.com/docs) on the same release schedule.

Use this guide to point Claude Code at a workspace you've already provisioned through Claude Platform on AWS. For the AWS subscription and workspace setup that comes before this, see the [Claude Platform on AWS documentation](https://platform.claude.com/docs/en/build-with-claude/claude-platform-on-aws).

> [!NOTE]
>
> Subscribing through AWS Marketplace provisions a new Anthropic organization tied to your AWS account. This organization is separate from any organization you already have with Anthropic, and credentials don't transfer between them. Use the workspace ID and API keys from the AWS-linked organization, not from a pre-existing Claude Console account.

Some Claude Code features are unavailable or work differently on Claude Platform on AWS. See the [feature availability matrix](/docs/en/feature-availability#summary-by-provider) and the [features that need feature-flag fetching](/docs/en/env-vars#features-that-need-feature-flag-fetching).

> [!NOTE]
>
> To use Claude Platform on AWS in the **Code** tab of the Claude Desktop app, see [Deploy Claude Desktop on 3P with Claude Platform on AWS](https://claude.com/docs/third-party/claude-desktop/claude-platform-on-aws).

## Prerequisites

Before configuring Claude Code, you need:

* An active Claude Platform on AWS subscription through AWS Marketplace
* A workspace in your AWS-linked Anthropic organization, with its workspace ID
* An IAM principal with permission to invoke the Anthropic service, or an API key scoped to the workspace
* For SigV4 authentication, AWS credentials from your environment, `~/.aws/credentials`, or an attached IAM role. The AWS CLI is required only for the SSO login flow.

## Setup

### 1. Configure AWS credentials

Claude Code supports two authentication methods for Claude Platform on AWS. Choose the method that fits how your team manages access:

* [AWS credentials with SigV4](#use-aws-credentials-with-sigv4): authenticate as an IAM principal, with credentials from the standard AWS credential chain
* [Workspace API key](#use-a-workspace-api-key): authenticate with a long-lived key you generate in the AWS Console

#### Use AWS credentials with SigV4

Claude Code signs requests with SigV4 using the standard AWS credential chain: environment variables, shared credentials in `~/.aws/credentials`, IAM roles, AWS SSO sessions, and any other sources the AWS SDK supports.

For local use, log in with the AWS CLI before starting Claude Code. The example below uses an SSO profile, but any method that produces credentials in the standard locations works.

```bash theme={null}
aws sso login --profile my-profile
export AWS_PROFILE=my-profile
```

For CI and automation, give the runner an IAM role with permission to invoke the Anthropic service and set `AWS_REGION`. The credential chain picks the role up automatically.
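A minimal sketch of the shell setup for a CI job, assuming the runner's IAM role is already attached. The region is an example value, and clearing leftover variables is a suggested precaution rather than a required step.

```bash
# Assumption: the runner's IAM role is already attached, so no keys are exported here.
export AWS_REGION=us-east-1  # example region; use your own

# Precaution: drop a leftover profile or workspace API key so neither is used instead of the role.
unset AWS_PROFILE ANTHROPIC_AWS_API_KEY
```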

If your SSO credentials expire mid-session, configure [`awsAuthRefresh`](/docs/en/amazon-bedrock#advanced-credential-configuration) so Claude Code re-runs your login command and retries instead of failing. Add the command to your [settings file](/docs/en/settings), such as `~/.claude/settings.json`:

```json theme={null}
{
  "awsAuthRefresh": "aws sso login --profile my-profile"
}
```

Claude Code also runs this command at startup when it can't validate your existing AWS credentials.
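The refresh-and-retry pattern can be sketched roughly as follows. `with_auth_refresh` is a hypothetical helper, not part of Claude Code, and it simplifies the behavior by refreshing after any failure rather than only after a credential failure.

```bash
# Hypothetical helper: run a command; if it fails, run the refresh command and retry once.
with_auth_refresh() {
  refresh_cmd=$1
  shift
  if "$@"; then
    return 0
  fi
  # Simplification: any failure triggers the refresh, not only expired credentials.
  sh -c "$refresh_cmd" || return 1
  "$@"
}

# Example:
#   with_auth_refresh "aws sso login --profile my-profile" aws sts get-caller-identity
```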

To refresh credentials manually once `awsAuthRefresh` is configured, run `/login`, select **3rd-party platform**, then select **Claude Platform on AWS · refresh credentials** under **Using 3rd-party platforms**. Claude Code runs the configured command and re-reads your AWS credentials without a restart.

#### Use a workspace API key

A workspace API key is a long-lived secret, useful when you don't want to manage federated AWS credentials. Generate one in the AWS Console under **Claude Platform on AWS → API keys** and set it as `ANTHROPIC_AWS_API_KEY`:

```bash theme={null}
export ANTHROPIC_AWS_API_KEY=your-workspace-api-key
```

Claude Code sends the key in the `x-api-key` header. The key takes precedence over SigV4, so Claude Code ignores any AWS credentials in your environment. API keys from a separate Claude Console organization won't work here.
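As a rough model of this precedence rule, the sketch below reports which method applies for the current environment. `auth_method` is a hypothetical helper.

```bash
# Hypothetical helper: report which authentication method the precedence rule selects.
auth_method() {
  if [ -n "${ANTHROPIC_AWS_API_KEY+set}" ]; then
    echo "x-api-key"
  else
    echo "sigv4"
  fi
}

auth_method
```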

Treat workspace API keys like any other production credential. The `env` block in your [user settings file](/docs/en/settings) scopes the key to Claude Code on your machine without exporting it globally.
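One way to create such a file is sketched below. `write_key_settings` is a hypothetical helper; it assumes the key contains no characters that need JSON escaping, and it refuses to overwrite an existing file.

```bash
# Hypothetical helper: create a new settings file whose env block holds the key.
write_key_settings() {
  target=$1
  key=$2  # assumption: no quotes or backslashes that would need JSON escaping
  if [ -e "$target" ]; then
    echo "$target already exists; add the env entry by hand" >&2
    return 1
  fi
  mkdir -p "$(dirname "$target")"
  (
    umask 077  # make the file readable and writable by its owner only
    cat > "$target" <<EOF
{
  "env": {
    "ANTHROPIC_AWS_API_KEY": "$key"
  }
}
EOF
  )
}

# Example:
#   write_key_settings ~/.claude/settings.json your-workspace-api-key
```

If the settings file already exists, merge the `env` entry into it so your other settings are preserved.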

> [!NOTE]
>
> The `/login` and `/logout` commands don't sign you into a claude.ai subscription for Claude Platform on AWS. Authentication runs through your AWS credentials or workspace API key.

### 2. Configure Claude Code

Set the environment variables that route Claude Code through Claude Platform on AWS instead of the default Anthropic API.

```bash theme={null}
export CLAUDE_CODE_USE_ANTHROPIC_AWS=1
export ANTHROPIC_AWS_WORKSPACE_ID=wrkspc_01ABCDEFGHIJKLMN
export AWS_REGION=us-east-1
```

`ANTHROPIC_AWS_WORKSPACE_ID` is required. Claude Code sends it on every request as the `anthropic-workspace-id` header. Replace the example `wrkspc_01ABCDEFGHIJKLMN` value with your own workspace ID from your Claude Platform on AWS setup.

Claude Code computes the base URL as `https://aws-external-anthropic.{region}.api.aws` from the AWS region, which it resolves with the [same precedence as Amazon Bedrock](/docs/en/amazon-bedrock#3-configure-claude-code). To override the URL directly, set `ANTHROPIC_AWS_BASE_URL`.
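A simplified sketch of that rule follows. `base_url` is a hypothetical helper, and it reads the region only from `AWS_REGION` instead of following the full region precedence.

```bash
# Hypothetical helper: an explicit override wins; otherwise build the URL from the region.
base_url() {
  if [ -n "${ANTHROPIC_AWS_BASE_URL:-}" ]; then
    echo "$ANTHROPIC_AWS_BASE_URL"
  else
    # Simplification: only AWS_REGION is consulted here.
    echo "https://aws-external-anthropic.${AWS_REGION}.api.aws"
  fi
}

AWS_REGION=us-east-1
unset ANTHROPIC_AWS_BASE_URL
base_url  # prints https://aws-external-anthropic.us-east-1.api.aws
```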

Claude Platform on AWS is opt-in even when AWS credentials are present in your environment. Amazon Bedrock and Microsoft Foundry take precedence in provider routing, so unset `CLAUDE_CODE_USE_BEDROCK` and `CLAUDE_CODE_USE_FOUNDRY` if they're set.
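For example, a minimal way to switch a shell over from another provider, assuming the variables were exported in that shell rather than set in a settings file:

```bash
# Assumption: these flags came from this shell, not from a settings file env block.
unset CLAUDE_CODE_USE_BEDROCK CLAUDE_CODE_USE_FOUNDRY

# Opt in to Claude Platform on AWS.
export CLAUDE_CODE_USE_ANTHROPIC_AWS=1
```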

### 3. Pin model versions

Claude Platform on AWS uses the same model IDs as the direct Claude API.

Model aliases such as `opus` resolve to Claude Code's built-in defaults for Claude Platform on AWS, which can lag the newest release. For each alias's default version, see [Model aliases](/docs/en/model-config#model-aliases).

If you deploy Claude Code to a team, pin the model IDs explicitly so a new release doesn't move everyone at once:

```bash theme={null}
export ANTHROPIC_DEFAULT_FABLE_MODEL=claude-fable-5
export ANTHROPIC_DEFAULT_OPUS_MODEL=claude-opus-4-8
export ANTHROPIC_DEFAULT_SONNET_MODEL=claude-sonnet-5
export ANTHROPIC_DEFAULT_HAIKU_MODEL=claude-haiku-4-5
```

For the full list of model IDs and aliases, see [Models overview](https://platform.claude.com/docs/en/about-claude/models/overview). For other model-related variables, see [Model configuration](/docs/en/model-config).

[Prompt caching](/docs/en/prompt-caching) is enabled automatically. To request a 1-hour cache TTL instead of the 5-minute default, set `ENABLE_PROMPT_CACHING_1H=1`. The API bills 1-hour cache writes at a higher rate. See [prompt caching pricing](https://platform.claude.com/docs/en/build-with-claude/prompt-caching#pricing) for the rates.
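Because 1-hour writes cost more, you may prefer to enable the longer TTL for individual sessions only. A minimal sketch, where `claude_1h` is a hypothetical wrapper name:

```bash
# Hypothetical wrapper: request the 1-hour cache TTL for this launch only.
claude_1h() {
  ENABLE_PROMPT_CACHING_1H=1 claude "$@"
}
```

Running `claude_1h` requests the 1-hour TTL, while plain `claude` keeps the 5-minute default as long as the variable isn't set elsewhere.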

To set different TTLs for your main conversation and for the requests Claude Code makes outside it, [choose the TTL yourself](/docs/en/prompt-caching#choose-the-ttl-yourself).

### 4. Launch and verify

Start Claude Code and confirm the routing:

```bash theme={null}
claude
```

The startup banner shows `Claude Platform on AWS` when the provider is active. Run `/status` to check the details: the `API provider` line reads `Claude Platform on AWS`, and the output includes your `Workspace ID`, the `AWS region`, and the `Claude Platform on AWS base URL` if you set an override.

## Use the Agent SDK

The [Agent SDK](/docs/en/agent-sdk/overview) reads the same environment variables as the CLI, so any program that spawns the Claude Code subprocess can target Claude Platform on AWS. Before the call, set `CLAUDE_CODE_USE_ANTHROPIC_AWS` and `ANTHROPIC_AWS_WORKSPACE_ID`, and provide either `ANTHROPIC_AWS_API_KEY` or AWS credentials.

```typescript theme={null}
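import { query } from "@anthropic-ai/claude-agent-sdk";

// Set these before calling query() so the Claude Code subprocess inherits them.
process.env.CLAUDE_CODE_USE_ANTHROPIC_AWS = "1";
process.env.ANTHROPIC_AWS_WORKSPACE_ID = "wrkspc_01ABCDEFGHIJKLMN"; // replace with your workspace ID
process.env.AWS_REGION = "us-east-1";

// Log each message as it streams back. Top-level await requires an ES module.
for await (const msg of query({ prompt: "What's in this repo?" })) {
  console.log(msg);
}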
```

This example relies on the ambient AWS credential chain for SigV4. To authenticate with a workspace API key instead, set `ANTHROPIC_AWS_API_KEY` the same way. For the broader Agent SDK surface, see [Agent SDK overview](/docs/en/agent-sdk/overview).

## Route through a corporate proxy

To route traffic through a proxy or [LLM gateway](/docs/en/llm-gateway), set `ANTHROPIC_AWS_BASE_URL` to the proxy's address. Claude Code sends requests to that URL with the same workspace and authentication headers, so any gateway that forwards them unchanged works.

```bash theme={null}
export CLAUDE_CODE_USE_ANTHROPIC_AWS=1
export ANTHROPIC_AWS_WORKSPACE_ID=wrkspc_01ABCDEFGHIJKLMN
export ANTHROPIC_AWS_BASE_URL=https://anthropic-proxy.example.com
```

If your gateway signs requests itself, set `CLAUDE_CODE_SKIP_ANTHROPIC_AWS_AUTH=1` so Claude Code sends unsigned requests and lets the gateway add SigV4 headers before forwarding to AWS. If the gateway requires its own token, set it in `ANTHROPIC_AUTH_TOKEN`.

```bash theme={null}
export CLAUDE_CODE_USE_ANTHROPIC_AWS=1
export CLAUDE_CODE_SKIP_ANTHROPIC_AWS_AUTH=1
export ANTHROPIC_AWS_WORKSPACE_ID=wrkspc_01ABCDEFGHIJKLMN
export ANTHROPIC_AWS_BASE_URL=https://anthropic-proxy.example.com
```
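For a signing gateway that also requires its own token, a sketch of the combined setup looks like this. The token, workspace ID, and proxy URL are placeholders.

```bash
export CLAUDE_CODE_USE_ANTHROPIC_AWS=1
export CLAUDE_CODE_SKIP_ANTHROPIC_AWS_AUTH=1  # the gateway adds the SigV4 headers
export ANTHROPIC_AWS_WORKSPACE_ID=wrkspc_01ABCDEFGHIJKLMN  # placeholder
export ANTHROPIC_AWS_BASE_URL=https://anthropic-proxy.example.com  # placeholder
export ANTHROPIC_AUTH_TOKEN=your-gateway-token  # placeholder: token issued by your gateway
```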

## Troubleshooting

Run `/status` to see the resolved provider and any explicitly configured workspace ID, region, base URL override, and auth-skip setting. This is the fastest way to confirm that Claude Code is targeting Claude Platform on AWS.

### `403 Forbidden` or `AccessDenied` on every request

The IAM principal Claude Code resolved likely lacks permission to invoke the Anthropic service in your workspace. Check the role attached to your AWS profile or the runner that started Claude Code. Verify that it has the `aws-external-anthropic` actions documented in the [IAM action reference](https://platform.claude.com/docs/en/api/claude-platform-on-aws-iam-actions) and the [AWS STS actions](https://platform.claude.com/docs/en/build-with-claude/claude-platform-on-aws#iam-policies) that API calls also require.
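To find out which principal to check, you can ask AWS STS from the same shell that starts Claude Code. This sketch assumes the AWS CLI is installed and resolves the same credentials that Claude Code does; `show_principal` is a hypothetical helper.

```bash
# Hypothetical helper: print the ARN of the identity the AWS CLI resolves.
# Assumption: the CLI and Claude Code pick up the same credentials in this shell.
show_principal() {
  aws sts get-caller-identity --query Arn --output text
}
```

Run `show_principal`, then review the policies attached to the user or role named in the ARN.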

If you set `ANTHROPIC_AWS_API_KEY`, the key takes precedence over SigV4, and the principal that uses it also needs the [`aws-external-anthropic:CallWithBearerToken` action](https://platform.claude.com/docs/en/build-with-claude/claude-platform-on-aws#api-key-authentication). If the key is stale, regenerate it in the AWS Console under **Claude Platform on AWS → API keys**. To fall back to your AWS credentials, unset the variable.
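To test the fallback without changing your current shell, one option is to unset the key for a single launch. `claude_sigv4` is a hypothetical wrapper, and it assumes the key was exported in the shell rather than set in a settings file.

```bash
# Hypothetical wrapper: the parentheses run the body in a subshell,
# so the key stays set in the calling shell.
# Assumption: the key comes from the shell, not from a settings file env block.
claude_sigv4() (
  unset ANTHROPIC_AWS_API_KEY
  claude "$@"
)
```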

### Requests fail with a missing-workspace error

`ANTHROPIC_AWS_WORKSPACE_ID` is likely unset or empty. Every Claude Platform on AWS request must include the workspace ID, and your AWS credentials don't imply one. Find the ID in your Claude Platform on AWS setup and export it before starting Claude Code.
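A launch script can catch this early with a check along these lines. `require_workspace_id` is a hypothetical helper that inspects only the shell environment, not settings files.

```bash
# Hypothetical helper: fail when the workspace ID is missing from the environment.
# printenv sees only exported variables, which are the ones a child process inherits.
require_workspace_id() {
  if [ -z "$(printenv ANTHROPIC_AWS_WORKSPACE_ID)" ]; then
    echo "ANTHROPIC_AWS_WORKSPACE_ID is unset, empty, or not exported" >&2
    return 1
  fi
}

# Example:
#   require_workspace_id && claude
```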

### Requests still go to `api.anthropic.com`

`CLAUDE_CODE_USE_ANTHROPIC_AWS` is likely unset or set to a value that doesn't parse as truthy. Set it to `1` and run `/status` to confirm the resolved provider. If `CLAUDE_CODE_USE_BEDROCK` or `CLAUDE_CODE_USE_FOUNDRY` is also set, that provider takes precedence over Claude Platform on AWS.
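Both causes can be checked from the shell with a sketch like this one. `check_routing` is a hypothetical helper; it accepts only `1` as enabled and flags any non-empty competing variable, which may be stricter than Claude Code's own parsing.

```bash
# Hypothetical helper: report exported variables that could misroute requests.
check_routing() {
  rc=0
  # Assumption: only "1" counts as enabled here.
  if [ "$(printenv CLAUDE_CODE_USE_ANTHROPIC_AWS)" != "1" ]; then
    echo "CLAUDE_CODE_USE_ANTHROPIC_AWS is not exported as 1"
    rc=1
  fi
  # Assumption: any non-empty value is reported as a conflict.
  for var in CLAUDE_CODE_USE_BEDROCK CLAUDE_CODE_USE_FOUNDRY; do
    if [ -n "$(printenv "$var")" ]; then
      echo "$var is set and may take precedence"
      rc=1
    fi
  done
  return "$rc"
}
```

No output from `check_routing` means the shell environment looks correct; `/status` remains the authoritative check.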

## Additional resources

The platform documentation covers the subscription, workspace, and IAM setup you complete before configuring Claude Code:

* [Claude Platform on AWS overview](https://platform.claude.com/docs/en/build-with-claude/claude-platform-on-aws): subscription, workspace setup, and product reference
* [IAM action reference](https://platform.claude.com/docs/en/api/claude-platform-on-aws-iam-actions): permissions and managed policies