# Configure cloud environments
Source: https://code.claude.com/docs/en/cloud-environments

Configure cloud environments for Claude Code cloud sessions: network access levels, environment variables, setup scripts, and environment caching.

> [!NOTE]
>
> Cloud environments apply to [cloud sessions](/docs/en/claude-code-on-the-web), which are available on Pro, Max, Ultra, and Team plans, and for Enterprise users with [a seat that includes Claude Code](https://support.claude.com/en/articles/11845131-use-claude-code-with-your-team-or-enterprise-plan).

Each [cloud session](/docs/en/claude-code-on-the-web) runs in a cloud environment. You can configure an environment to allow or deny [network access](#access-levels), [set environment variables](#set-environment-variables) for the session, store [network secrets](#add-network-secrets), and run a [setup script](#setup-scripts) before Claude starts working.

The same environments apply wherever you start a cloud session:

* The [Desktop app](/docs/en/desktop)
* The [Claude mobile app](/docs/en/mobile)
* Your browser at [claude.ai/code](https://claude.ai/code)
* The terminal with [`claude --cloud`](/docs/en/claude-code-on-the-web#from-terminal-to-cloud)
* [Cloud scheduled tasks](/docs/en/routines)
* [Claude Tag](https://claude.com/docs/claude-tag/overview)

Each of these surfaces can also route to a [self-hosted environment](/docs/en/self-hosted-environments). [Availability and limitations](/docs/en/self-hosted-environments#availability-and-limitations) covers what a Claude Tag session in a self-hosted environment needs before it can use [Claude Tag bundles](https://claude.com/docs/claude-tag/concepts/glossary#bundle).

> [!NOTE]
>
> [Remote Control](/docs/en/remote-control) sessions connect the web and mobile interfaces to a session on your own machine, which uses your machine's network and files, not a cloud environment. To choose the environment a Claude Tag channel uses, see [Set the environment a Claude Tag channel uses](#set-the-environment-a-claude-tag-channel-uses).

## The Default environment

If you don't have an environment yet, onboarding sets up the **Default** environment, unless your organization has [turned off personal environments](#if-your-organization-turned-off-personal-environments). How you get it depends on where you onboard:

* **CLI flows**: Claude Code tries to create **Default** for you, for example after `/web-setup` sends your token.
* **Web onboarding on Pro, Max, and Ultra**: you get **Default** automatically.
* **Web onboarding on Team and Enterprise**: in some organizations, claude.ai/code creates **Default** for you. If you see a **Create your first cloud environment** form instead, keep the form's defaults and click the **Create & finish** button to create the same **Default** environment.

**Default** carries only the baseline settings:

* [**Limited** network access](#access-levels): sessions reach package registries and other [allowlisted domains](#default-allowed-domains).
* No other configuration: **Default** defines no environment variables or setup script, so sessions start with just the [pre-installed tools](#installed-tools).

With only **Default** available, every session runs in it. When you have more than one environment, sessions choose one per surface:

* In the Desktop app, the mobile app, and at claude.ai/code, sessions you start yourself use the environment shown in the [selector](#configure-your-environment). An [organization default](#organization-shared-environments) set by an Owner fills the selection when you haven't picked one. Threads in a [project](/docs/en/claude-projects#project-settings-reference) use the environment set in the project's settings instead.
* From the CLI, Claude Code uses your [`/remote-env` pick](#select-an-environment-from-the-cli). Without a pick, it falls back to the Anthropic-hosted environment when your list has one, and otherwise to the first environment in your list that isn't a bridge environment. A bridge environment is an entry that [Remote Control](/docs/en/remote-control) registers to represent your own machine rather than a cloud environment. For a [self-hosted environment](/docs/en/self-hosted-environments), passing `--environment <environment-id>` with its `ccpool_` ID [when you dispatch a session](/docs/en/self-hosted-environments-testing#run-the-test-loop) overrides both the `/remote-env` pick and the fallback for that invocation. Claude Code rejects Anthropic-hosted `env_` IDs passed to the flag, so use `/remote-env` to target those. The flag requires Claude Code v2.1.224 or later.
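
The CLI's selection order can be sketched as a short function. This is a minimal model of the rules in the list, not Claude Code's implementation. The `Environment` type, the `kind` labels, the function name, and the sample IDs are hypothetical. Leave archived environments out of the list you pass in, so a saved pick that you archived falls through to the fallback.

```python
from dataclasses import dataclass
from typing import Optional


@dataclass(frozen=True)
class Environment:
    """Hypothetical record for one entry in your environment list."""
    id: str
    kind: str  # hypothetical labels: "anthropic", "self-hosted", or "bridge"


def pick_cli_environment(
    environments: list[Environment],
    remote_env_pick: Optional[str] = None,
    environment_flag: Optional[str] = None,
) -> Optional[str]:
    """Return the ID a CLI cloud session would target, or None if none fits."""
    # The --environment flag overrides everything, but rejects env_ IDs.
    if environment_flag is not None:
        if environment_flag.startswith("env_"):
            raise ValueError("use /remote-env for Anthropic-hosted environments")
        return environment_flag
    # The /remote-env pick comes next. An archived pick uses the fallback.
    if any(env.id == remote_env_pick for env in environments):
        return remote_env_pick
    # First fallback: the Anthropic-hosted environment, when the list has one.
    for env in environments:
        if env.kind == "anthropic":
            return env.id
    # Second fallback: the first entry that isn't a Remote Control bridge.
    for env in environments:
        if env.kind != "bridge":
            return env.id
    return None


# Hypothetical IDs for illustration.
envs = [
    Environment("bridge-laptop", "bridge"),
    Environment("ccpool_example", "self-hosted"),
    Environment("env_example", "anthropic"),
]
print(pick_cli_environment(envs))  # env_example
```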

Configure an environment when the default isn't enough: when Claude needs to reach domains outside the [default allowlist](#default-allowed-domains), needs environment variables set for its sessions, or needs dependencies installed before it starts working.

## Configure your environment

Add, edit, and archive environments from the environment selector under the message box on the screen where you start a new session at [claude.ai/code](https://claude.ai/code). To reach that screen, complete [web onboarding](/docs/en/web-quickstart). For the Desktop app, see [Cloud sessions](/docs/en/desktop#cloud-sessions). Environments you create are personal to your account; [shared environments](#organization-shared-environments) created by an Owner appear in the selector alongside them. See [Installed tools](#installed-tools) for what's available without any configuration.

The selector appears only until you send a new session's first message. To edit the environment of a running cloud session of your own, open the **⋯** menu after the session title at the top, then select **Edit environment**.

**1. Open the environment selector**

On the new-session screen, select the first control in the row under the message box.

**2. Add or edit an environment**

The position of the message box on your screen determines where the menu lists your environments:

* **In the middle of the window**: open the **Environments** submenu. To find the **Default** environment, type its name in the search field at the top of the first menu.
* **Anywhere else**: look under the **Cloud** heading. To see the rest of a long list, select the **More** row.

Then add or edit an environment:

* **Add an environment**: select **New environment** to open the **New environment** dialog. Fill in the form and select **Add environment**. Your new session then uses the environment you added.
* **Edit an environment**: hover over the environment's row and select the settings icon that appears on its right to open its dialog.

When you add an environment or edit one of your own, select the dialog's [**Network access**](#network-access), [**Setup script**](#add-a-setup-script), or [**Environment variables**](#set-environment-variables) row to open that setting. After your last change, save with **Add environment** for a new environment or **Save changes** for an existing one. To store an API key outside the session, see [Add network secrets](#add-network-secrets).

### Set up an environment with Claude

To have Claude propose an environment's settings, select the **Set up with Claude** button in the **New environment** dialog and send the prefilled message. To change a personal environment, ask Claude in a cloud session that uses the environment.

For example, this prompt asks for access to a package registry:

```text
The build can't reach our package registry. Update this environment so it can.
```

Claude shows its proposal on a card. When you accept the card, you save its settings to the environment. Check them first, including any [setup script](#setup-scripts), which runs as root. Decline the card if it contains a key, token, or password you don't want [Claude's commands to read](#set-environment-variables).

If Claude asks for a key, enter it at claude.ai/code in the form Claude shows, which saves it as a [network secret](#add-network-secrets). Don't paste it into a message.

### Set environment variables

Environment variables use `.env` format, one `KEY=value` pair per line. Plain values don't need quotes, and if you quote a value with a matching pair, the quotes don't become part of the value. Quote a value that spans multiple lines or contains a `#`: in an unquoted value, `#` starts a comment and the rest of the line is dropped.

The following example defines three variables.

```text
NODE_ENV=development
LOG_LEVEL=debug
DATABASE_URL=postgres://localhost:5432/myapp
```
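
The quoting and comment rules are easiest to see in a small parser. This is a minimal sketch of the rules described above, not the parser the environment uses. The `parse_env` name and the sample keys are hypothetical.

```python
import re

PAIR = re.compile(
    r"^(?P<key>[^=#\n]+)="                # KEY= at the start of a line
    r'(?:"(?P<double>[^"]*)"'             # double-quoted, may span lines
    r"|'(?P<single>[^']*)'"               # single-quoted, may span lines
    r"|(?P<plain>[^#\n]*))",              # unquoted, stops at # or line end
    re.MULTILINE,
)


def parse_env(text: str) -> dict[str, str]:
    """Hypothetical helper: turn .env text into a dict of values."""
    values = {}
    for match in PAIR.finditer(text):
        if match["double"] is not None:
            value = match["double"]
        elif match["single"] is not None:
            value = match["single"]
        else:
            value = match["plain"]
        values[match["key"]] = value
    return values


# Hypothetical keys that exercise each rule.
sample = """\
LOG_LEVEL=debug
DOCS_URL=https://example.com/page#top
QUOTED_URL="https://example.com/page#top"
BANNER="first line
second line"
"""
parsed = parse_env(sample)
print(parsed["DOCS_URL"])    # https://example.com/page
print(parsed["QUOTED_URL"])  # https://example.com/page#top
```

The unquoted `DOCS_URL` silently loses its `#top` fragment, while the quoted version keeps it.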

A session loads the environment's values as ordinary environment variables, so the commands Claude runs can read them. Exceptions include these:

* **`OTEL_*` variables**: Claude Code keeps these for its own [telemetry export](/docs/en/monitoring-usage#telemetry-from-cloud-sessions-and-claude-tag)
* **Model provider credentials**: an Anthropic-hosted environment withholds variables such as `ANTHROPIC_API_KEY` from commands

After you edit, add, or remove a variable, an existing session in an Anthropic-hosted environment keeps the values it last read until its VM is restored or rebuilt:

* **Restored**: you send a message after the VM [paused while idle](#time-limits)
* **Rebuilt**: you reopen the session after the paused VM was [reclaimed](/docs/en/claude-code-on-the-web#environment-expired)

To use a new value right away, start a new session or ask Claude to set it on the command it runs, such as `LOG_LEVEL=trace npm test`.
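
A value set on a command applies to that command's process only, and the session's own value stays unchanged. This minimal sketch shows the same effect with a child process. The `run_with_override` helper is hypothetical, and setting `LOG_LEVEL` in the script stands in for the value the session last read.

```python
import os
import subprocess
import sys


def run_with_override(name: str, value: str) -> str:
    """Hypothetical helper: return the value a child process sees for `name`."""
    # Copy the current environment and replace one key for the child only.
    child_env = {**os.environ, name: value}
    result = subprocess.run(
        [sys.executable, "-c", f"import os; print(os.environ[{name!r}])"],
        env=child_env,
        capture_output=True,
        text=True,
        check=True,
    )
    return result.stdout.strip()


# Assumption: this stands in for the value the session last read.
os.environ["LOG_LEVEL"] = "debug"
print(run_with_override("LOG_LEVEL", "trace"))  # trace
print(os.environ["LOG_LEVEL"])                  # debug
```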

A cloud session also sets some variables itself when it starts. For [`CLAUDE_AUTOCOMPACT_PCT_OVERRIDE`](/docs/en/env-vars), the value the session sets overrides one you add here, so adding that key here has no effect.

Anyone who uses the environment can read the values. In an Anthropic-hosted environment, use a [network secret](#add-network-secrets) instead for a key the agent proxy can attach to a request. The [requests that never get a secret](#requests-that-never-get-the-credential) are listed there.

### Add network secrets

A network secret is an API key or token you store on a cloud environment so Claude can call that API. The key is stored outside the session's VM. After a request to a host you listed leaves the VM, Anthropic's agent proxy adds the key to it. Sessions can use the key, and they can read it if the API echoes it in a response, so save a narrowly scoped key.

Network secrets are available on Pro, Max, Ultra, Team, and Enterprise plans.

#### Requirements

These requirements decide whether you can add a secret and whether the agent proxy can use it once added:

* **Role**: on Team and Enterprise plans, these limits apply if you have the Admin or User role in your claude.ai organization:
  * **Your own environment**: the **Add secret** button opens a [shorter form](#add-a-secret-without-the-role)
  * **A shared environment**: ask an Owner to add the secret. Owners [add and delete its secrets](#add-a-credential) from admin settings
* **Environment type**: an Anthropic-hosted cloud environment. A [self-hosted environment](/docs/en/self-hosted-environments) doesn't have network secrets
* **API reachability**: the API accepts connections from the internet, because requests leave from Anthropic's network
* **Encryption keys**: if your organization uses customer-managed encryption keys, you can't save network secrets
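
The requirements above can be read as a decision about where, if anywhere, you add a secret. This is a minimal sketch of that decision, not product logic. The function, its parameters, and the returned labels are hypothetical, and API reachability isn't modeled because it affects whether the secret works, not where you add it.

```python
def secret_route(
    plan: str,
    role: str,
    shared: bool = False,
    self_hosted: bool = False,
    customer_managed_keys: bool = False,
) -> str:
    """Hypothetical helper: say where a network secret can be added."""
    # Either condition rules out network secrets entirely.
    if self_hosted or customer_managed_keys:
        return "unavailable"
    # The role limits apply to Admin and User on Team and Enterprise plans.
    limited = plan in {"Team", "Enterprise"} and role in {"Admin", "User"}
    if shared:
        return "ask an Owner" if limited else "admin settings"
    return "shorter form" if limited else "full form"


print(secret_route("Team", "Admin"))               # shorter form
print(secret_route("Team", "User", shared=True))   # ask an Owner
print(secret_route("Team", "Owner", shared=True))  # admin settings
```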

#### Add a secret

You add secrets one at a time. To change a secret's hosts, delete it and add it again.

To add a secret to a [shared environment](#organization-shared-environments), open it for editing from the **Cloud environments** page in [admin settings](https://claude.ai/admin-settings), select its **Network secrets** row, then continue from step 2. If you have the [Admin or User role](#requirements) on a Team or Enterprise plan, follow step 1 on your own environment, then [fill in the shorter form](#add-a-secret-without-the-role).

**1. Open the environment's network secrets**

[Open the environment for editing](#configure-your-environment) at [claude.ai/code](https://claude.ai/code). In the **Edit cloud environment** dialog, select the **Network secrets** row. You see the secrets already on the environment, each with the hosts it applies to.

**2. Add the secret**

Select **Add secret**. For an API key that travels in a request header, keep the default **Secret type**, **Bearer**, and fill in these fields:

* **Allowed websites**: the API's hosts, such as `api.example.com`. A leading `*.` matches every subdomain
* **Custom headers**: one row for the header that carries the key. The row already has `Authorization` as the **Header name** and `Bearer` as the **Prefix**; paste the key itself as the **Value**. For a header like `X-Api-Key` that takes the bare value, change the name and clear the prefix
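
The three header fields combine into a single request header. This minimal sketch shows the result for both cases in the list, using the standard `Authorization: Bearer` form, where one space separates the prefix and the value. The `build_header` name and the placeholder key are hypothetical.

```python
def build_header(
    value: str, name: str = "Authorization", prefix: str = "Bearer"
) -> tuple[str, str]:
    """Hypothetical helper: combine Header name, Prefix, and Value."""
    # Standard Bearer form: one space between the prefix and the value.
    return name, (f"{prefix} {value}" if prefix else value)


# "example-key" is a placeholder, not a real credential.
print(build_header("example-key"))
# ('Authorization', 'Bearer example-key')
print(build_header("example-key", name="X-Api-Key", prefix=""))
# ('X-Api-Key', 'example-key')
```

Paste only the key itself as the **Value**.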

For an API that authenticates another way, pick a different **Secret type**. The list is the same one [Claude Tag](https://claude.com/docs/claude-tag/overview), the Slack integration for Team and Enterprise plans, offers for [connections](https://claude.com/docs/claude-tag/admins/add-connections).

**3. Save the secret**

Select **Add**. The secret appears in the list with its hosts, saved without the dialog's **Save changes** button. You can't view the value again after saving.

To confirm the secret works, start a session in the environment and ask Claude to call the API, for example with `curl`. The API answers as if the key were in the request, and the key doesn't appear in the session's environment variables.
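
The same check can be scripted: send a request with no credential and look at the status code. This is a minimal sketch, assuming that Python's requests leave the session through the agent proxy as `curl` requests do, and that the API answers 401 or 403 when a key is missing or wrong. All function names are hypothetical.

```python
import urllib.error
import urllib.request


def build_request(url: str) -> urllib.request.Request:
    """Hypothetical helper: a GET request that carries no credential."""
    return urllib.request.Request(url, method="GET")


def fetch_status(url: str, timeout: float = 10.0) -> int:
    """Hypothetical helper: send the request and return the HTTP status code."""
    try:
        with urllib.request.urlopen(build_request(url), timeout=timeout) as response:
            return response.status
    except urllib.error.HTTPError as error:
        # urlopen raises HTTPError for error statuses such as 401 and 403.
        return error.code


def describe_status(status: int) -> str:
    """Hypothetical helper: interpret the status code."""
    if 200 <= status < 300:
        return "authenticated"
    # Assumption: the API uses 401 or 403 for a missing or invalid key.
    if status in (401, 403):
        return "rejected: check the secret's hosts and header"
    return f"inconclusive: HTTP {status}"
```

Inside a session, call `describe_status(fetch_status(url))` with an endpoint of your API that requires authentication. A public endpoint succeeds with or without the secret, so it proves nothing.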

If the secrets list marks a secret **Not sent**, the note under it says why and what to do. When two secrets list the same host, the agent proxy sends only one of them.

#### Add a secret with the Admin or User role

If you have the [Admin or User role](#requirements) on a Team or Enterprise plan, the **Add secret** form takes one secret for one host.

To add a secret, follow these steps:

1. Select your environment's [**Network secrets** row](#add-a-credential)
2. Select the **Add secret** button
3. Fill in these fields:
   * **Host**: the one host that gets the secret, such as `api.example.com`. The form doesn't accept a `*.` wildcard
   * **Secret type**: **Token** for a key that travels in a request header, or **Username and password**. For a token, paste the key in the **Token** field. For a header other than `Authorization`, such as `X-Api-Key`, change **Header** to its name
4. Select the form's **Add secret** button to save

#### Which requests get the secret

The agent proxy attaches a secret to a request when the request's host matches one you listed on that secret. Sessions can reach those hosts even when the environment's [network access level](#access-levels) wouldn't otherwise allow them, except the [hosts that don't get the secret](#requests-that-never-get-the-credential). The secret applies to the environment's sessions, whoever started them.

With the [unified HIPAA configuration](#network-access-with-the-unified-hipaa-configuration) applied, an Owner has to allow the host first.

> [!NOTE]
>
> To send a secret with a setup script's request, [put `with-network-secrets` before the command](#use-an-api-key-in-a-setup-script).

#### Requests that never get the secret

The agent proxy never attaches a secret you add to these requests:

* **GitHub**: the [GitHub proxy](#github-proxy) authenticates requests to GitHub instead, so you don't need a network secret for it
* **The Anthropic API and public package registries**: `api.anthropic.com`, `registry.npmjs.org`, `jsr.io`, `npm.jsr.io`, `pypi.org`, `files.pythonhosted.org`, `index.crates.io`, and `proxy.golang.org`. If your program calls the Claude API with a Console API key, see [Fix blocked Claude API calls](#call-the-claude-api)
* **Some content delivery networks (CDNs)**: requests that [skip the agent proxy](#network-access)
* **Claude Code's telemetry export**: if your OpenTelemetry collector requires a credential, see [Telemetry from cloud sessions and Claude Tag](/docs/en/monitoring-usage#telemetry-from-cloud-sessions-and-claude-tag)
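
The host match and the exclusions above can be sketched together. This is a minimal model, not the agent proxy's logic. The function names are hypothetical, and the two GitHub hosts are stand-ins because the list doesn't name them. CDN and telemetry traffic aren't modeled.

```python
# Hosts named in the list of requests that never get a secret.
NEVER_ATTACHED = {
    "api.anthropic.com", "registry.npmjs.org", "jsr.io", "npm.jsr.io",
    "pypi.org", "files.pythonhosted.org", "index.crates.io", "proxy.golang.org",
}
# Stand-ins for GitHub, which its own proxy authenticates.
NEVER_ATTACHED |= {"github.com", "api.github.com"}


def host_matches(pattern: str, host: str) -> bool:
    """Hypothetical helper: exact match, or any subdomain for a leading *."""
    if pattern.startswith("*."):
        # A leading *. matches every subdomain.
        return host.endswith(pattern[1:])
    return host == pattern


def attaches_secret(secret_hosts: list[str], host: str) -> bool:
    """Hypothetical helper: would a request to `host` get the secret?"""
    if host in NEVER_ATTACHED:
        return False  # exclusions win even when the host is listed
    return any(host_matches(pattern, host) for pattern in secret_hosts)


secret_hosts = ["*.example.com", "pypi.org"]
print(attaches_secret(secret_hosts, "api.example.com"))  # True
print(attaches_secret(secret_hosts, "pypi.org"))         # False
```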

### Select an environment from the CLI

Run `/remote-env` in your terminal to choose the default environment for cloud sessions you create from the CLI, such as with [`claude --cloud`](/docs/en/claude-code-on-the-web#from-terminal-to-cloud). The command opens a picker of your existing environments and saves your choice to the `remote.defaultEnvironmentId` key in your [user settings](/docs/en/settings#where-settings-live). Your choice applies in every project on your machine until you change it, unless the same key is set at a higher-precedence [settings layer](/docs/en/settings#settings-precedence), such as a repo's project settings.

A [self-hosted environment](/docs/en/self-hosted-environments) ID, which has the form `ccpool_...`, follows a stricter source rule. See [`remote.defaultEnvironmentId`](/docs/en/settings-reference#remote-defaultenvironmentid) for the settings layers Claude Code honors it from.
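
For an Anthropic-hosted ID, the precedence rule amounts to taking the value from the highest layer that sets the key. This minimal sketch uses two layers and reads the key as it's nested in a settings file, `defaultEnvironmentId` under `remote`. The function name and IDs are hypothetical, and the stricter rule for `ccpool_` IDs isn't modeled.

```python
from typing import Optional

KEY = "defaultEnvironmentId"


def resolve_default(layers: list[tuple[str, dict]]) -> Optional[tuple[str, str]]:
    """Hypothetical helper: `layers` is ordered from highest precedence down."""
    for layer_name, settings in layers:
        remote = settings.get("remote", {})
        if KEY in remote:
            return layer_name, remote[KEY]  # the first layer with the key wins
    return None


# Dicts with made-up IDs stand in for real settings files.
user = ("user", {"remote": {KEY: "env_personal"}})
print(resolve_default([("project", {}), user]))
# ('user', 'env_personal')
print(resolve_default([("project", {"remote": {KEY: "env_repo"}}), user]))
# ('project', 'env_repo')
```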

`/remote-env` only sets the default: it doesn't start a session, and it can't add or edit environments. Manage them from the [environment selector](#configure-your-environment).

### Archive an environment

Before you archive an environment, update what uses it, including:

* **Scheduled tasks**: point [cloud scheduled tasks](/docs/en/routines#edit-and-control-scheduled-tasks) that use the environment at another one, because archiving turns them off.
* **Network secrets**: let running sessions that use the environment's secrets finish, because archiving can end their access. Delete secrets you no longer want, because they can stay stored afterward.
* **CLI default**: if you saved the environment with `/remote-env`, run that command again to pick another one. If you archive it first, CLI cloud sessions start in the [fallback environment](#the-default-environment) until you pick a new one.

To archive an environment you created, open it for editing, then select **Archive environment** and confirm. An Owner archives a [shared environment](#organization-shared-environments) from the **Cloud environments** page in [admin settings](https://claude.ai/admin-settings). Sessions already running in the environment continue after you archive it.

The environment dialog and the **Cloud environments** page have no option to delete an Anthropic-hosted environment. An Owner can delete a [self-hosted environment](/docs/en/self-hosted-environments) from that page.

### Organization-shared environments

On Team and Enterprise plans, an Owner can create cloud environments that are shared with every member of the organization. The same role manages everything else on the **Cloud environments** admin page, including [self-hosted environments](/docs/en/self-hosted-environments); the Admin role can't open the page. The roles that can open it are the same ones that can [manage server-managed settings](/docs/en/server-managed-settings#access-control).

Shared environments can appear in each member's [environment selector](#configure-your-environment), so a team can standardize on one configuration. Select a shared environment's settings icon there to see a summary of its configuration. The summary is read-only for every member, Owners included.

An Owner makes an environment available to the organization in one of two ways:

* **Create a shared environment**: use the **Cloud environments** page in [admin settings](https://claude.ai/admin-settings), which is also where Owners edit and archive shared environments. Each one has a name, a [network access level](#access-levels), [environment variables](#set-environment-variables) in `.env` format, and a [setup script](#setup-scripts).
* **Share a personal environment**: in the environment selector, open one of your own environments other than **Default** for editing, then share it from the **Who can use it** row. The environment keeps its ID, so sessions and scheduled tasks that already use it aren't affected, and every member can then see it and start sessions in it.

Owners choose the organization's [default environment](#the-default-environment) separately, at [claude.ai/admin-settings/claude-code](https://claude.ai/admin-settings/claude-code).

To let a shared environment's sessions use an API key, add a [network secret](#add-network-secrets) when you edit the environment on the **Cloud environments** page. Don't put secrets in its environment variables, because members' sessions can read them.

### Turn off personal environments

To limit what members can do in cloud sessions, such as which domains their sessions can reach, set those limits on your [shared environments](#organization-shared-environments), then turn off personal environments. A personal environment is an Anthropic-hosted environment that belongs to one person, such as their [**Default** environment](#the-default-environment). Turning them off requires a Team or Enterprise plan and an [Owner role](/docs/en/server-managed-settings#access-control).

While they're off, new sessions, runs of [cloud scheduled tasks](/docs/en/routines), and [project](/docs/en/claude-projects) threads can't start in any personal environment, including an Owner's. A session already running in one can keep going until it's [idle](#time-limits). After that, it can't run commands or reach its files, so ask everyone to push their work first.

**1. Set up an environment for members**

At [**Organization settings > Cloud environments**](https://claude.ai/admin-settings/cloud-environments), add or edit a shared environment. To limit its domains, [select **Limited** and list the domains you allow](#allow-specific-domains). If [self-hosted environments](/docs/en/self-hosted-environments) are available to your organization, you can use one instead.

With the unified HIPAA configuration applied, follow [Allow a domain in a shared environment](#allow-a-domain-in-a-shared-environment), because shared environments don't get the domains you allowed under **Allow network egress**.

**2. Make it your organization's default**

At [**Organization settings > Claude Code**](https://claude.ai/admin-settings/claude-code), select it in the **Default environment** list. You can't turn off personal environments without a default.

**3. Turn off personal environments**

At [**Organization settings > Cloud environments**](https://claude.ai/admin-settings/cloud-environments), turn off the **Allow members to create personal environments** toggle. It can take a few minutes to apply.

[Code Review](/docs/en/code-review), [Cowork](https://claude.com/docs/cowork/overview), and projects with no environment selected can still run in built-in environments that Anthropic manages, instead of your shared ones.

#### If your organization turned off personal environments

If you see "Environments are managed by your organization" or "Your organization doesn't allow sessions in this environment", an Owner may have turned off personal environments. Select a [shared](#organization-shared-environments) or [self-hosted](/docs/en/self-hosted-environments) environment for your new sessions, [scheduled tasks](/docs/en/routines#edit-and-control-scheduled-tasks), and [projects](/docs/en/claude-projects#choose-an-environment-for-threads). In the CLI, use [`/remote-env`](#select-an-environment-from-the-cli). Your personal environments are still saved in [**Settings > Code**](https://claude.ai/settings/claude-code#cloud-environments).

### Set the environment a Claude Tag channel uses

To give a [Claude Tag](https://claude.com/docs/claude-tag/overview) channel a toolchain that isn't [pre-installed](#installed-tools), an Owner can create a [shared environment](#organization-shared-environments) whose [setup script](#setup-scripts) installs it.

Point the channel at an environment in one of two ways:

* Set a shared or self-hosted environment as the organization's [default environment](#the-default-environment) at [claude.ai/admin-settings/claude-code](https://claude.ai/admin-settings/claude-code).
* [Pin one to a channel](https://claude.com/docs/claude-tag/admins/troubleshooting#channel-sessions-use-the-wrong-environment-or-can%E2%80%99t-find-one) in the Claude Tag admin settings.

## Network access

Each environment sets one network access level, which controls the outbound connections its sessions can make. A new environment starts at **Limited** with **Allow package managers** checked, so its sessions reach package registries and other [allowlisted domains](#default-allowed-domains). If your organization has the unified HIPAA configuration applied, read [Network access with the unified HIPAA configuration](#network-access-with-the-unified-hipaa-configuration) first.

To change an environment's network access, [open it for editing](#configure-your-environment) and use the **Network access** selector in the dialog. A [shared environment](#organization-shared-environments) opens read-only there, so an Owner changes its network access from the **Cloud environments** page in [admin settings](https://claude.ai/admin-settings) instead. The control that opens the selector appears on the app surfaces listed under [The Default environment](#the-default-environment) and in the [cloud scheduled task editor](/docs/en/routines#environments-and-network-access).

> [!NOTE]
>
> In your own environments, the MCP connectors you enable work without adding their hosts to the **Allowed domains** field, because connector traffic travels through Anthropic's servers. To limit which tools Claude can reach, turn off any connector you don't need.
>
> If a [shared environment](#organization-shared-environments) is set to **None**, or was ever saved at **Limited** with the **Allow package managers** checkbox cleared, its sessions can start without the connectors whose hosts aren't listed. To keep a connector that a member enables on a session or scheduled task, an Owner selects **Limited** and adds the host from the connector's server URL to the **Allowed domains** field. Sessions that start afterward get the connector.
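
The entry an Owner adds is the host, without the URL's scheme, port, or path. This minimal sketch extracts each host and reports the ones missing from an **Allowed domains** list. The function names and server URLs are hypothetical, and the sketch compares exact names only, so it ignores `*.` entries.

```python
from urllib.parse import urlsplit


def connector_host(server_url: str) -> str:
    """Hypothetical helper: return the lowercase host of a server URL."""
    host = urlsplit(server_url).hostname
    if host is None:
        raise ValueError(f"no host in {server_url!r}")
    return host


def missing_hosts(server_urls: list[str], allowed_domains: str) -> list[str]:
    """Hypothetical helper: hosts absent from a one-domain-per-line list."""
    # Assumption: exact names only; wildcard entries aren't expanded.
    listed = {line.strip() for line in allowed_domains.splitlines()}
    return sorted({connector_host(url) for url in server_urls} - listed)


# Made-up connector URLs for illustration.
urls = ["https://mcp.example.com/sse", "https://tools.example.org:8443/mcp"]
print(missing_hosts(urls, "mcp.example.com\n"))  # ['tools.example.org']
```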

When you change an Anthropic-hosted environment's network access, existing sessions follow the new setting within about a minute for requests that commands such as `curl` send through the [agent proxy](#add-network-secrets). If a request is still blocked after that, start a new session.

Requests to some package registries, such as npm and PyPI, and to some content delivery networks (CDNs) skip the agent proxy. If you remove access to one of these hosts, existing sessions might still reach it.

### Access levels

The **Network access** field in the [environment dialog](#configure-your-environment) takes one of three levels:

| Level | Outbound connections |
| :- | :- |
| **None** | No outbound network access through the session's network |
| **Limited** | The [default allowlist](#default-allowed-domains) of package registries, GitHub, and cloud SDKs while **Allow package managers** is checked, plus any [domains you list](#allow-specific-domains). See [what a blocked request looks like](/docs/en/errors#host-not-allowed-in-a-cloud-session). |
| **Full** | Any domain |

Whichever level you pick, sessions can still reach these, because each one takes a path that doesn't go through the session's network allowlist:

* GitHub, through its [separate proxy](#github-proxy)
* [MCP connectors](#network-access) you enable in your own environments, through Anthropic's servers
* The hosts you listed on the environment's [network secrets](#add-network-secrets), except the [hosts that never get the secret](#requests-that-never-get-the-credential)
  * With the [unified HIPAA configuration](#network-access-with-the-unified-hipaa-configuration) applied, an Owner has to allow the host first
* Outside the unified HIPAA configuration, domains that your organization allows in the **Everywhere** settings at [**Organization settings > Claude Tag**](https://claude.ai/admin-settings/claude-tag), through the [agent proxy](#add-network-secrets)
* The Anthropic API, for Claude Code's own requests, even at **None**, as noted under [Security and isolation](/docs/en/claude-code-on-the-web#security-and-isolation)
* The Anthropic API, for calls your code makes, except the [blocked calls](#call-the-claude-api)

An environment saved as **Trusted** or **Custom** keeps reaching the same hosts, and its dialog shows one of the three levels when you open it:

* **Saved as Trusted**: opens as **Limited** with **Allow package managers** checked
* **Saved as Custom**: opens as **Limited** with its **Allowed domains** list and **Allow package managers** as you set them, or as **Full** if the list contained a bare `*`
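
The mapping above can be written as a small function. This is a minimal sketch of the two rules, not how the setting is stored. The function name and dictionary keys are hypothetical.

```python
def opens_as(
    saved_level: str,
    domains: tuple[str, ...] = (),
    package_managers: bool = False,
) -> dict:
    """Hypothetical helper: how a Trusted or Custom environment opens."""
    if saved_level == "Trusted":
        return {"level": "Limited", "domains": (), "package_managers": True}
    if saved_level == "Custom":
        # Only a bare * entry maps to Full; *.example.com doesn't.
        if "*" in domains:
            return {"level": "Full"}
        return {
            "level": "Limited",
            "domains": domains,
            "package_managers": package_managers,
        }
    raise ValueError(f"expected Trusted or Custom, got {saved_level!r}")


print(opens_as("Custom", ("*.example.com",))["level"])  # Limited
print(opens_as("Custom", ("*",))["level"])              # Full
```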

### Allow specific domains

With the unified HIPAA configuration applied, follow [Network access with the unified HIPAA configuration](#network-access-with-the-unified-hipaa-configuration) instead.

To allow domains that aren't in the [default allowlist](#default-allowed-domains), select **Limited** in the environment's **Network access** selector, then list one domain per line in the **Allowed domains** field. A leading `*.` matches every subdomain. This example lists three entries an internal project might need: two exact hosts and one wildcard.

```text
api.example.com
*.internal.example.com
registry.example.com
```

While the **Allow package managers** checkbox is checked, sessions in this environment reach the [default allowlist](#default-allowed-domains) as well as the domains you list. Clear the checkbox to exclude the default allowlist. In a shared environment, clearing it [can also drop connectors](#network-access), and checking it again may not bring them back. See [Access levels](#access-levels) for the traffic that doesn't go through this allowlist.
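
The access level, the checkbox, and the domain list combine into one check per host. This is a minimal model of that check, not the real enforcement. The function names are hypothetical, and `DEFAULT_ALLOWLIST` is a two-host stand-in for the real list. Traffic that bypasses the allowlist isn't modeled.

```python
# A tiny stand-in for the real default allowlist.
DEFAULT_ALLOWLIST = ["pypi.org", "registry.npmjs.org"]


def entry_matches(entry: str, host: str) -> bool:
    """Hypothetical helper: exact match, or any subdomain for a leading *."""
    if entry.startswith("*."):
        # A leading *. matches every subdomain.
        return host.endswith(entry[1:])
    return host == entry


def is_allowed(
    host: str, level: str, domains: list[str], package_managers: bool
) -> bool:
    """Hypothetical helper: does the session's allowlist admit `host`?"""
    if level == "None":
        return False
    if level == "Full":
        return True
    # Limited: your entries, plus the default list while the box is checked.
    entries = domains + (DEFAULT_ALLOWLIST if package_managers else [])
    return any(entry_matches(entry, host) for entry in entries)


domains = ["api.example.com", "*.internal.example.com", "registry.example.com"]
print(is_allowed("db.internal.example.com", "Limited", domains, False))  # True
print(is_allowed("pypi.org", "Limited", domains, True))                  # True
print(is_allowed("pypi.org", "Limited", domains, False))                 # False
```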

If your organization uses [artifacts](/docs/en/artifacts#availability), you don't need `*.frame.claudeusercontent.com` in the list for sessions to read them. When the list leaves that host out, Claude Code reads artifact content through the session's connection to Anthropic instead. Keep the host in an allowlist in two situations:

* **Sessions in this environment open another organization's public artifacts**: Claude Code fetches those from the host directly, so add it to this list.
* **You're configuring the local CLI or a self-hosted runner**: keep the host in that allowlist. See [network access requirements](/docs/en/network-config#network-access-requirements) and the self-hosted [network requirements](/docs/en/self-hosted-environments-deploy#network-requirements).

Outside the [unified HIPAA configuration](#network-access-with-the-unified-hipaa-configuration), each environment has its own allowed-domains list. No [server-managed setting](/docs/en/server-managed-settings) adds domains to that list. To give a team one standard list, an Owner can create an [organization-shared environment](#organization-shared-environments) with **Limited** network access and that list.

To stop members from using their own lists, an Owner can [turn off personal environments](#turn-off-personal-environments).

### Network access with the unified HIPAA configuration

If your organization has the [unified HIPAA configuration](/docs/en/hipaa-setup#cloud-sessions-and-remote-control-under-the-hipaa-configuration) applied and a cloud session [can't reach a domain](/docs/en/errors#host-not-allowed-in-a-cloud-session), such as a package registry, ask an Owner to allow it. Send the Owner the domain, the environment your sessions run in, and the procedure below that matches it.

To check whether the configuration is applied, open the [environment dialog](#configure-your-environment) for **Default** or another personal environment and select **Network access**. It's applied if the dialog shows "Your organization's policy sets which domains cloud sessions can reach."

#### Allow a domain for personal environments

With the unified HIPAA configuration applied, an Owner does the first two steps and the developer does the third, for sessions in **Default** and in members' other personal environments:

**1. Turn on network egress**

Go to [**Organization settings > Capabilities**](https://claude.ai/admin-settings/capabilities), turn on the **Allow network egress** toggle, and accept the notice if one appears. Code execution in chat and Cowork can also reach the domains you allow under it.

Values saved earlier apply again as soon as the toggle is on, so check the rows in the next step right away, and change any values you no longer want.

**2. Allow the domains**

Set the rows that appear under the **Allow network egress** toggle:

* **Domain allowlist**: select **Package managers only** to allow the npm, Yarn, PyPI, and crates.io registries and a few other hosts, such as Ubuntu's package archives and `raw.githubusercontent.com`. Sessions don't get the whole [default allowlist](#default-allowed-domains). Select **None** to allow only the hosts listed under **Additional allowed domains**.
* **Additional allowed domains**: add every other host you need by its exact name, such as `registry.example.com`. Cloud sessions skip wildcard entries such as `*.example.com` and internal names such as those that end in `.internal` or `.local`.

Don't leave **Domain allowlist** set to **All domains**. With that value, cloud sessions can't reach any domain you allow here, so select **Package managers only** or **None**. Accept the notice if one appears after a change.

**3. Select Limited and start a new session**

In your environment's dialog, select **Limited** in the **Network access** selector, which stays enabled. Then save and start a new session. You can't save **Full**, and an Owner still has to allow the host of a [network secret](#add-network-secrets) before sessions can reach it.
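
Before you send a list of hosts to an Owner, you can screen it for entries that cloud sessions skip. This is a minimal sketch. The `check_host_entry` helper and the sample hosts are hypothetical, and it checks only wildcards and the `.internal` and `.local` suffixes, so sessions might skip other internal names too.

```bash theme={null}
#!/bin/bash
# Hypothetical helper: reports whether an allowlist entry looks usable.
# Assumption: only wildcards and two internal suffixes are checked.
check_host_entry() {
  case "$1" in
    *'*'*)              echo "skipped (wildcard): $1" ;;
    *.internal|*.local) echo "skipped (internal name): $1" ;;
    *)                  echo "exact name: $1" ;;
  esac
}

# Sample hosts for illustration. Quote wildcards so the shell doesn't expand them.
for host in registry.example.com '*.example.com' cache.corp.internal; do
  check_host_entry "$host"
done
```

Replace each wildcard entry with the exact hostnames your tools contact.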

#### Allow a domain in a shared environment

Sessions in a [shared environment](#organization-shared-environments) don't get the domains allowed for personal environments. To allow a domain for sessions in one shared environment with the unified HIPAA configuration applied, an Owner follows these steps:

**1. Select Limited in the shared environment**

Go to the **Cloud environments** page in [admin settings](https://claude.ai/admin-settings) and open the environment for editing. Select **Limited** under **Network access**. Leave **Allow network egress** at **Organization settings > Capabilities** as it is.

**2. Allow the domains**

Use either or both of the fields that appear under **Limited**:

* **Allow package managers**: check it to allow the npm, Yarn, PyPI, and crates.io registries and a few other hosts, such as Ubuntu's package archives and `raw.githubusercontent.com`. Sessions don't get the whole [default allowlist](#default-allowed-domains).
* **Allowed domains**: add every other host you need by its exact name.

**3. Save the environment**

Save the environment and accept the notice if one appears. Save even if everything was already set, because sessions can't reach any of the environment's domains until an Owner saves it with the unified HIPAA configuration applied.

After the Owner saves, the developer starts a new session in the shared environment.

### Fix blocked Claude API calls

Starting the week of December 14, 2026, some Claude API calls your code makes with another organization's credential fail in Anthropic-hosted sessions with **None** or **Limited** [network access](#access-levels). Your Claude Console API keys count as another organization's credentials, because sessions run in your claude.ai organization.

[Blocked calls](https://platform.claude.com/docs/en/managed-agents/limited-sandbox-api-calls/rejected-calls) include Messages, Files, and [Managed Agents](https://platform.claude.com/docs/en/managed-agents/overview) requests, and [scheduled task triggers](/docs/en/routines#trigger-a-scheduled-task).

> [!NOTE]
>
> From January 13, 2027 UTC, blocked calls also include Admin, Analytics, and Compliance API requests.

With an API key, most blocked calls return HTTP 403 with this message:

```text theme={null}
Access restricted by network policy. Contact IT Administrator.
```

File uploads and downloads return HTTP 404. Some Managed Agents errors start with `Requests sent from a sandbox with restricted network access` or `The organization that sent this request is not allowed from this sandbox`.
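
To tell a blocked call apart from an ordinary API error, you can match the status code and body against these messages. The sketch below assumes you already captured both values. The `classify_api_error` helper and its labels are hypothetical, and it recognizes only the messages listed in this section.

```bash theme={null}
#!/bin/bash
# Hypothetical helper. Arguments: HTTP status code, response body.
# Assumption: only the messages quoted in this section are matched.
classify_api_error() {
  case "$1:$2" in
    403:*"Access restricted by network policy"*)
      echo "blocked call" ;;
    *"Requests sent from a sandbox with restricted network access"* | \
    *"The organization that sent this request is not allowed from this sandbox"*)
      echo "blocked Managed Agents call" ;;
    404:*)
      # A 404 is ambiguous: the resource might simply not exist.
      echo "possibly blocked, if this was a file upload or download" ;;
    *)
      echo "not a recognized block" ;;
  esac
}

classify_api_error 403 "Access restricted by network policy. Contact IT Administrator."
```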

To keep using a Console API key, run your program on your machine, in CI, or on your servers. If it has to run in the session, see [Allow API keys from other organizations](#allow-keys-from-other-organizations) instead.

After you move the program, remove the key from these places so sessions stop using it:

* The environment's [variables](#set-environment-variables) and [setup script](#setup-scripts). For a [shared environment](#organization-shared-environments), ask an Owner.
* The prompts of your [cloud scheduled tasks](/docs/en/routines)
* The `.env` files and repositories that sessions use
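
For the files in a repository, a search that prints only file names can find leftover keys without copying them into your terminal or transcript. This sketch assumes GNU `grep`, keys that start with `sk-ant-`, and the variable name `ANTHROPIC_API_KEY`. The `find_key_files` helper is hypothetical, so adjust the patterns to match how your project stores the key.

```bash theme={null}
#!/bin/bash
# Hypothetical helper: lists files under a directory that mention a key.
# Assumption: keys start with sk-ant- or are stored as ANTHROPIC_API_KEY.
find_key_files() {
  # -r recurses (including dotfiles such as .env), -I skips binary files,
  # and -l prints file names instead of the matching lines.
  grep -rIl --exclude-dir=.git --exclude-dir=node_modules \
    -e 'sk-ant-' -e 'ANTHROPIC_API_KEY' "$1"
}
```

Run `find_key_files .` from the repository root. The search skips git history, so a key that was committed earlier still exists in old commits.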

#### Allow API keys from other organizations

To use your Console API keys in cloud sessions, allow your Claude Console organization or every organization on your plan's **Capabilities** page:

* **Pro, Max, and Ultra**: go to [**Settings > Capabilities**](https://claude.ai/settings/capabilities)
* **Team and Enterprise**: ask an Owner to make the change at [**Organization settings > Capabilities**](https://claude.ai/admin-settings/capabilities)

Run your program outside the session if the **Capabilities** page doesn't let you allow organizations, or if the calls still fail.

If your program creates or changes [Managed Agents](https://platform.claude.com/docs/en/managed-agents/overview) resources, run it outside the session. Many of those requests, such as ones that send session events or run a deployment, fail whichever organizations you allow.

##### Allow keys from specific organizations

If the **Capabilities** page shows the **Trusted organizations for sandboxes** list, use it to allow keys from only the organizations you name. The list also covers Cowork cloud sessions, Claude Tag, and code execution in Claude chats.

> [!WARNING]
>
> Add only organizations you trust, because malicious code in a sandbox could send data to them.

To allow your Console organization, follow these steps:

1. Add your Console organization to the **Trusted organizations for sandboxes** list.
2. If the **Allow API keys and sign-ins from any organization** setting is on, turn it off and wait about 15 minutes.
   * Sessions that start or resume before the change takes effect can keep using unlisted organizations' keys until they stop.
3. Start a new session to apply the list.

Send [scheduled task triggers](/docs/en/routines#trigger-a-scheduled-task) from outside the session, because they stay blocked for listed organizations.

##### Allow keys from every organization

To use any organization's keys in cloud sessions, turn on the **Allow API keys and sign-ins from any organization** setting for the claude.ai organization that runs your sessions.

> [!WARNING]
>
> Turning on this setting isn't recommended, because everyone in the organization loses the security protection that blocks other organizations' credentials. Affected products include:
>
> * Claude Code cloud sessions and cloud scheduled tasks
> * [Cowork](https://claude.com/docs/cowork/overview) cloud sessions that a person, a schedule, or a trigger starts
> * [Claude Tag](https://claude.com/docs/claude-tag/overview) in Slack
> * Code execution in Claude chats

After you turn on the setting, wait about 15 minutes for it to take effect, then start a new session.

Turning the setting off also takes about 15 minutes. Sessions that start or resume before the change takes effect can keep using other organizations' keys until they [stop](/docs/en/claude-code-on-the-web#environment-expired).

### Fix a Go module that fails to download

If your Anthropic-hosted environment has **Limited** network access, `go get` can fail for a module on a less common host, such as `go.example.com/mylib`. You might see errors such as:

* `unrecognized import path`
* `The egress proxy does not look this Go module up`

To fix these errors, have Go skip the Go module proxy and fetch the module directly. Add the module's host, such as `go.example.com`, to the [**Allowed domains** field](#allow-specific-domains) and to Go's `GOPRIVATE` variable. Go also skips checksum verification against `sum.golang.org` for hosts in `GOPRIVATE`, so add only hosts you trust.

To set `GOPRIVATE`, add this line with the module's host to the [setup script](#setup-scripts), above any line that downloads modules:

```bash theme={null}
go env -w GOPRIVATE=go.example.com
```

Separate multiple hosts with commas, such as `go.example.com,git.example.com`. If you set `GOPRIVATE` in your [environment variables](#set-environment-variables), add the hosts there too, because the environment variable overrides the setup script's value.

If the module's code is on another host, add that host to the **Allowed domains** field too. Start a new session to run the updated script, then retry the download.
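
Because an environment variable can override the setup script's value, it helps to check the effective value from inside the new session. `go env GOPRIVATE` prints the value Go uses. In this sketch, the `check_goprivate` helper is hypothetical and compares literal entries only, so it reports a host covered by a glob pattern as missing.

```bash theme={null}
#!/bin/bash
# Hypothetical helper: checks whether a host is a literal entry in GOPRIVATE.
# Assumption: entries are plain hostnames, not glob patterns.
check_goprivate() {
  # Wrap both sides in commas so only a whole entry matches.
  case ",$(go env GOPRIVATE)," in
    *",$1,"*) echo "listed: $1" ;;
    *)        echo "missing: $1"; return 1 ;;
  esac
}
```

Ask Claude to run `check_goprivate go.example.com` before it retries `go get`.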

### GitHub proxy

In Anthropic-hosted environments, all GitHub operations go through a dedicated proxy that keeps your real GitHub credentials outside the session's VM, regardless of the environment's [access level](#access-levels). Sessions in a self-hosted environment authenticate git operations with credentials your deployment provides. [Configure git](/docs/en/self-hosted-environments-deploy#configure-git) covers those options, including per-session minted credentials and an opt-in to this same proxy.

The GitHub proxy handles credentials and restricts requests as follows:

* **Git credentials**: the git client inside the VM uses a scoped credential, which the proxy verifies and swaps for your actual GitHub token.
* **API requests**: requests from the built-in GitHub tools, and from `gh` under the [`proxy-injected` placeholder](#work-with-github-issues-and-pull-requests), go out with your real credentials substituted.
* **Push restrictions**: the proxy rejects branch deletions and pushes of anything other than a branch, such as a tag. It doesn't limit which branches a push can update. To do that, use branch protection rules or rulesets on GitHub.
* **Repository scope**: the proxy serves GitHub API requests for the repositories attached to the session. An API request for another repository gets a 403 whose message starts with `GitHub access to` and contains `is not enabled for this session`. A source archive you fetch over a `github.com/{owner}/{repo}/archive/` or `codeload.github.com` URL gets that same 403 when the repository isn't attached, even a public one.
* **GraphQL restrictions**: the proxy rejects requests to GitHub's GraphQL endpoint with a 403 whose message starts with `GitHub GraphQL is not available from Claude Code sessions` and names the REST fallback, `gh api repos/{owner}/{repo}/...`. `gh` subcommands that use GraphQL, such as `gh pr` and `gh issue`, get the same 403. The restriction applies to every request through the proxy regardless of the credentials you supply, so a `GH_TOKEN` you set gets the same 403. Claude can't reach GitHub APIs that exist only in GraphQL, such as Projects v2, through the proxy.

Committed files from public repositories arrive through `raw.githubusercontent.com`, which the [security proxy](#security-proxy) handles instead. That domain is on the [default allowlist](#default-allowed-domains), so those files stay reachable as long as the environment's [network access](#access-levels) allows that list.
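
If you need only a few files from a public repository that isn't attached, fetching them one at a time avoids the 403 on source archives. This minimal sketch assumes the environment allows `raw.githubusercontent.com`. The `fetch_public_file` helper and the sample repository name are hypothetical.

```bash theme={null}
#!/bin/bash
# Hypothetical helper. Arguments: owner/repo, branch or commit, file path.
# Assumption: network access allows raw.githubusercontent.com.
fetch_public_file() {
  local repo="$1" ref="$2" file="$3"
  # -f fails on HTTP errors, -sS hides progress but shows errors, -L follows redirects.
  curl -fsSL "https://raw.githubusercontent.com/$repo/$ref/$file"
}
```

For example, `fetch_public_file example-org/example-repo main README.md > README.upstream.md` saves one file. Pass a commit SHA instead of a branch name to get the same content every time.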

### Security proxy

Cloud sessions in Anthropic-hosted environments run behind an HTTP/HTTPS network proxy for security and abuse prevention. In a [self-hosted environment](/docs/en/self-hosted-environments-deploy#default-deny-egress), outbound traffic leaves through your own network boundary instead. Outbound internet traffic from an Anthropic-hosted session's VM passes through the security proxy, which provides:

* Protection against malicious requests
* Rate limiting and abuse prevention

To fix connection errors in an Anthropic-hosted session, match the message you see:

* If `curl` reports `CONNECT tunnel failed, response 403` or Chrome reports `net::ERR_TUNNEL_CONNECTION_FAILED`, check that [network access](#network-access) allows the host.
* If a pre-installed tool such as `curl` reports `handshake failure`, the server it connects to might offer only outdated encryption. Ask whoever runs the server to [check and update it](https://claude.com/docs/third-party/claude-desktop/older-servers#check-an-https-server).
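
These two `curl` checks can be sketched as one probe that Claude runs in the session. The `diagnose_host` helper, its labels, and the 15-second limit are assumptions for illustration. A `connected` result means only that the server or proxy returned some HTTP response.

```bash theme={null}
#!/bin/bash
# Hypothetical helper: probes a host over HTTPS and labels the curl error.
diagnose_host() {
  local err
  # Discard the body and capture only curl's error text.
  # Assumption: 15 seconds is long enough for a healthy host.
  if err=$(curl -sS -o /dev/null --max-time 15 "https://$1/" 2>&1); then
    echo "connected"
    return 0
  fi
  case "$err" in
    *"CONNECT tunnel failed, response 403"*) echo "check network access for $1" ;;
    *"handshake failure"*)                   echo "check the TLS setup on $1" ;;
    *)                                       echo "other error: $err" ;;
  esac
  return 1
}
```

Run it with a hostname, such as `diagnose_host registry.example.com`.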

If you see an AWS or Google Cloud variable such as `AWS_ACCESS_KEY_ID` set to `proxy-injected`, the session set it as a placeholder, not a usable credential. For real credentials, see [Add network secrets](#add-network-secrets).
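
To see which variables hold the placeholder without printing any real values, you can filter the environment by value. This is a small sketch, and the `list_placeholder_vars` name is hypothetical.

```bash theme={null}
#!/bin/bash
# Hypothetical helper: prints the names of exported variables whose
# entire value is the placeholder. Other variables are never printed.
list_placeholder_vars() {
  env | sed -n 's/^\([A-Za-z_][A-Za-z0-9_]*\)=proxy-injected$/\1/p' | sort
}

list_placeholder_vars
```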

## What's available in cloud sessions

In Anthropic-hosted environments, each session gets a fresh virtual machine (VM) running Ubuntu 24.04 on x86_64, regardless of your own operating system and CPU architecture, with your repository cloned and common toolchains pre-installed. When a dependency provides precompiled binaries, such as Ruby gems with native extensions or prebuilt Python wheels, use its x86_64 Linux build to match the VM. This section covers the Anthropic-hosted defaults, the built-in GitHub tools, how to [run tests and services](#run-tests-start-services-and-add-packages), the [resource limits](#resource-limits) each VM gets, and the [time limits](#time-limits) on long-running work.

> [!NOTE]
>
> Sessions your organization routes to a [self-hosted environment](/docs/en/self-hosted-environments) run on your own runners instead, with the tools your runner image provides.

### What carries over from your setup

> [!NOTE]
>
> A cloud thread in a [project](/docs/en/claude-projects) loads less of the repository configuration in this table. It starts without `.mcp.json` servers or `.claude/settings.json` hooks and permission rules, and it can skip skills, agents, and commands. See [What threads pick up from your repositories](/docs/en/claude-projects#what-threads-pick-up-from-your-repositories).
>
> [PR Steward](/docs/en/pr-steward-pull-requests#save-pr-steward-instructions-for-everyone-in-a-repository) sessions and [Approvals classifier runs](/docs/en/approvals-classifiers#what-a-classifier-run-can-read-and-change) load less of it too.

Cloud sessions start from a fresh clone of your repository.

This table shows which parts of your setup are available in a cloud session:

| | Available in cloud sessions | Why |
| :- | :- | :- |
| Your repo's `CLAUDE.md` | Yes | Part of the clone |
| Your repo's `.claude/settings.json` hooks, plus `deny` and `ask` permission rules | Yes, if the session started with one repository and none was added since, except in [Claude Tag](https://claude.com/docs/claude-tag/overview) sessions and [the sessions that load less](#what-carries-over-from-your-setup) | Part of the clone. For a session with several repositories, see [which settings it reads](/docs/en/settings#settings-in-cloud-sessions) |
| Your repo's `.claude/settings.json` `allow` rules and [`additionalDirectories`](/docs/en/settings-reference#permissions-additionaldirectories) | No, in an Anthropic-hosted environment | These need [workspace trust](/docs/en/permissions#project-allow-rules-and-workspace-trust), which the session starts without |
| Your repo's `.mcp.json` MCP servers | Yes, if the session started with one repository and none was added since, except in Claude Tag sessions and [the sessions that load less](#what-carries-over-from-your-setup) | Part of the clone, found from the session's working directory. For a self-hosted environment, see [which repository's settings apply](/docs/en/self-hosted-environments-configuration#repository-settings-in-sessions-with-several-repositories) |
| Your repo's `.claude/rules/` | Yes | Part of the clone |
| Your repo's `.claude/skills/`, `.claude/agents/`, `.claude/commands/` | Yes | Part of the clone |
| Marketplaces declared in your repo's `.claude/settings.json` | No, in an Anthropic-hosted environment | The session doesn't add the marketplaces a repository lists under [`extraKnownMarketplaces`](/docs/en/settings-reference#extraknownmarketplaces). For a self-hosted environment, see [which repository's settings apply](/docs/en/self-hosted-environments-configuration#repository-settings-in-sessions-with-several-repositories) |
| Your organization's [server-managed settings](/docs/en/server-managed-settings) | Yes, except in [Claude Tag](https://claude.com/docs/claude-tag/overview) sessions and on a self-hosted runner that [uses Amazon Bedrock or Google Cloud's Agent Platform](/docs/en/self-hosted-environments-configuration#what-differs-from-sessions-on-the-anthropic-api) | Fetched from Anthropic's servers when the session starts. See [Surface coverage](/docs/en/model-config#surface-coverage) for how `availableModels` is enforced in cloud sessions. Settings deployed to your device through MDM or managed settings files don't reach the cloud environment. In a [self-hosted environment](/docs/en/self-hosted-environments), sessions also read the managed settings file in the runner image, per [how Claude Code combines managed sources](/docs/en/managed-settings#how-claude-code-combines-managed-sources) |
| Your user `~/.claude/CLAUDE.md` | No | Lives on your machine, not in the repo. See [Add personal preferences without committing to the repo](#add-personal-preferences-without-committing-to-the-repo) |
| Your user `~/.claude/skills/`, `~/.claude/agents/`, `~/.claude/commands/` | No | Live on your machine, not in the repo. Commit them to the repo's `.claude/` directory instead. Cloud sessions automatically load [skills you enable on claude.ai](/docs/en/skills#skills-in-cowork-and-cloud-sessions) |
| Plugins enabled only in your user settings | No | User-scoped `enabledPlugins` lives in `~/.claude/settings.json` on your machine. To use one, see the **Cloud session** tab under [Install a plugin](/docs/en/plugins/install#install-a-plugin) |
| MCP servers you added with `claude mcp add` at the default local scope or the user scope | No | At those scopes, the command writes to `~/.claude.json` on your machine. Run `claude mcp add --scope project` from the repository root to write the repo's [`.mcp.json`](/docs/en/mcp#project-scope), and commit that file |
| Proxy and TLS variables in your repo's `.claude/settings.json` `env` block, such as `NODE_EXTRA_CA_CERTS` and the [mTLS client certificate variables](/docs/en/network-config#mtls-authentication) | No, in an Anthropic-hosted environment | The hosting environment manages the session's API connection, so Claude Code ignores these keys |
| API keys and tokens for services Claude calls | In an Anthropic-hosted environment, as [network secrets](#add-network-secrets) | You add the key once on the environment and the agent proxy attaches it to requests for the hosts you list. A key the agent proxy [can't attach](#requests-that-never-get-the-credential) stays in an environment variable |
| Interactive auth like AWS SSO | No | Not supported. SSO requires browser-based login that can't run in a cloud session |

To make your own configuration available in cloud sessions, commit it to the repo.
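
For example, you can copy one user-level skill, agent, or command into the repo's `.claude/` directory. This sketch runs on your machine from the repository root. The `copy_to_repo` helper and the `release-notes` skill name are hypothetical.

```bash theme={null}
#!/bin/bash
# Hypothetical helper. Arguments: skills, agents, or commands; then the item name.
# Assumption: the current directory is the repository root.
copy_to_repo() {
  local src="$HOME/.claude/$1/$2" dest=".claude/$1/$2"
  [ -e "$src" ] || { echo "not found: $src" >&2; return 1; }
  # Refuse to overwrite something the repo already has.
  [ ! -e "$dest" ] || { echo "already exists: $dest" >&2; return 1; }
  mkdir -p ".claude/$1" && cp -R "$src" "$dest" && echo "copied to $dest"
}
```

Run `copy_to_repo skills release-notes`, review the copied files for personal details, and then commit and push them.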

Anyone who uses the environment can read its environment variables and setup script. The dialog's note under **Environment variables** says so and warns against putting secrets there. In an Anthropic-hosted environment, store a key the agent proxy can attach as a [network secret](#add-network-secrets) instead.

#### Add personal preferences without committing to the repo

In an Anthropic-hosted environment, add a [setup script](#setup-scripts) that writes `~/.claude/CLAUDE.md` for preferences you'd rather not put in a shared repository. Claude Code loads that file as [user instructions](/docs/en/memory#choose-where-to-put-claude-md-files) in the session. This example sets a commit-message preference:

```bash theme={null}
#!/bin/bash
mkdir -p ~/.claude
# Overwrite the file each time the script runs
cat > ~/.claude/CLAUDE.md <<'EOF'
Use conventional commit messages.
EOF
```

Put the script on one of your own environments rather than a [shared one](#organization-shared-environments).

Run `/context` in your next cloud session and confirm `/root/.claude/CLAUDE.md` appears under **Memory files**.

### Installed tools

Cloud sessions come with common language runtimes, build tools, and databases pre-installed. The table below summarizes what's included by category.

| Category | Included |
| :- | :- |
| **Python** | Python 3.x with pip, poetry, uv, black, mypy, pytest, ruff, and data packages such as pandas, SciPy, matplotlib, and scikit-learn |
| **Node.js** | 22 (default) and 24, with npm, yarn, pnpm, bun¹, eslint, prettier, chromedriver. To use 24, put `/opt/node24/bin` first on `PATH` in the same command as `node` |
| **Ruby** | 3.1, 3.2, 3.3 with gem, bundler, rbenv |
| **PHP** | 8.3 with Composer |
| **Java** | OpenJDK 21 with Maven and Gradle |
| **Go** | Go with module support |
| **Rust** | rustc and cargo |
| **C/C++** | GCC, Clang, cmake, ninja, conan |
| **Docker** | docker, dockerd, docker compose |
| **Databases** | PostgreSQL 16, Redis 7.0 |
| **Browser** | Chrome for Testing at `/usr/bin/google-chrome`, with the `CHROME_PATH` environment variable set to that path |
| **Utilities** | git, gh, jq, yq, ripgrep, tmux, vim, nano |

¹ Bun is installed but has known [proxy compatibility issues](#install-dependencies-with-a-sessionstart-hook) for package fetching.
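
To run a command under Node.js 24, prefix it with a `PATH` assignment, which applies to that command and the processes it starts. This sketch wraps the prefix in a hypothetical `with_node24` helper and uses the `/opt/node24/bin` path from the table.

```bash theme={null}
#!/bin/bash
# Hypothetical helper: runs one command with Node.js 24 first on PATH.
# The assignment lasts only for that command, so the shell's PATH is unchanged.
with_node24() {
  PATH="/opt/node24/bin:$PATH" "$@"
}
```

Define and call the helper in the same command, as in `with_node24 npm test`. For a one-off check, `PATH="/opt/node24/bin:$PATH" node --version` does the same thing without the helper.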

To get the versions of most of the tools in this table, ask Claude to run `check-tools` in a cloud session. It's a shell command installed on the session VM, not a slash command, and [Claude runs all VM commands for you](#run-tests-start-services-and-add-packages). For a tool it doesn't report, such as Ruby, PHP, bun, PostgreSQL, or Redis, ask Claude to run the tool's own version command, for example `psql --version`.
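
A short loop can collect those remaining versions in one pass. This sketch assumes each tool accepts `--version`, and the `report_versions` helper is hypothetical.

```bash theme={null}
#!/bin/bash
# Hypothetical helper: prints the first line of each tool's version output.
# Assumption: every tool passed in supports --version.
report_versions() {
  local tool
  for tool in "$@"; do
    if command -v "$tool" >/dev/null 2>&1; then
      printf '%s: %s\n' "$tool" "$("$tool" --version 2>&1 | head -n 1)"
    else
      printf '%s: not found\n' "$tool"
    fi
  done
}

report_versions ruby php bun psql redis-server
```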

Toolchains outside this list, such as the .NET SDK, aren't pre-installed even when their package registries are on the [default allowlist](#default-allowed-domains). Install them with a [setup script](#setup-scripts).

### Work with GitHub issues and pull requests

Cloud sessions include built-in GitHub tools that let Claude read issues, list pull requests, fetch diffs, and post comments without any setup. These tools authenticate through the [GitHub proxy](#github-proxy) using whichever method you configured under [GitHub authentication options](/docs/en/claude-code-on-the-web#github-authentication-options), so your token never enters the session's VM.

You can set `GH_TOKEN` or `GITHUB_TOKEN` yourself in [environment settings](#set-environment-variables), or leave both unset and let the [GitHub proxy](#github-proxy) authenticate for you:

* If you set a token, it passes through to the session's VM unchanged, so your scripts and GitHub's [`gh` CLI](https://cli.github.com) use it directly.
* If you set neither and the [GitHub proxy](#github-proxy) is handling authentication for your session, both variables read as the placeholder string `proxy-injected` in the commands Claude runs, and the proxy substitutes your real credentials on outbound GitHub requests. `gh api` calls for attached repositories work without a token of your own, but a script that reads `GITHUB_TOKEN` directly gets the placeholder, not a usable token.

A token you set is an ordinary environment variable, so anyone who uses the environment can read it; the proxy path keeps the credential out of the environment configuration and the session VM.

To check which case applies to your session, ask Claude to run `echo $GH_TOKEN`. If you set a token, this command prints the token itself in the session's output.
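
To check both variables without revealing a real token, you can print a label for each value instead. This is a minimal sketch, and the `token_state` helper and its labels are hypothetical.

```bash theme={null}
#!/bin/bash
# Hypothetical helper: describes a token value without printing it.
token_state() {
  case "$1" in
    "")             echo "not set" ;;
    proxy-injected) echo "placeholder, the proxy authenticates" ;;
    *)              echo "a token you set" ;;
  esac
}

echo "GH_TOKEN: $(token_state "${GH_TOKEN:-}")"
echo "GITHUB_TOKEN: $(token_state "${GITHUB_TOKEN:-}")"
```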

GitHub's [`gh` CLI](https://cli.github.com) is pre-installed. If you need a GitHub operation the built-in tools don't cover, ask Claude to call the REST API with `gh api`. `gh` subcommands that use the REST API, such as `gh workflow list`, work too. The proxy [rejects subcommands that use GraphQL](#github-proxy), such as `gh pr` and `gh issue`. `gh` reads `GH_TOKEN` automatically, so you don't need to run `gh auth login`.
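
These sketches show REST calls that can stand in for common `gh pr` and `gh issue` tasks. The function names and the sample repository are hypothetical, and they assume the repository is attached to the session.

```bash theme={null}
#!/bin/bash
# Hypothetical wrappers. The first argument is always owner/repo.
# Assumption: that repository is attached to the session.

# List open pull requests, similar to `gh pr list`.
list_prs() {
  gh api --paginate "repos/$1/pulls?state=open" \
    --jq '.[] | "#\(.number) \(.title)"'
}

# List open issues. This endpoint also returns pull requests, so filter them out.
list_issues() {
  gh api --paginate "repos/$1/issues?state=open" \
    --jq '.[] | select(.pull_request == null) | "#\(.number) \(.title)"'
}

# Comment on an issue or pull request. Arguments: owner/repo, number, text.
add_comment() {
  gh api --method POST "repos/$1/issues/$2/comments" -f body="$3"
}
```

For example, `list_prs example-org/example-repo` prints one line per open pull request.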

### Link output back to the session

Each cloud session has a transcript URL on claude.ai, and the session can read its own ID from the `CLAUDE_CODE_REMOTE_SESSION_ID` environment variable. Use this to put a traceable link in PR bodies, commit messages, Slack posts, or generated reports so a reviewer can open the run that produced them.

Claude Code instructs Claude to add a `Claude-Session: <url>` git trailer to commits in a cloud session. To turn off that trailer instruction, set [`attribution.sessionUrl`](/docs/en/settings-reference#attribution-sessionurl) to `false` in a [settings file the session reads](/docs/en/settings#settings-in-cloud-sessions).

To include the session link in something other than a commit or PR, such as a Slack message Claude posts or a report file it writes, have Claude run the following command and use its output. The command converts the `cse_` prefix in the environment variable's value to the `session_` prefix that the transcript URL expects:

```bash theme={null}
echo "https://claude.ai/code/${CLAUDE_CODE_REMOTE_SESSION_ID/#cse_/session_}"
```
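
A script that generates reports can append the link itself. This sketch applies the same prefix conversion with `sed` and does nothing when the variable is unset, such as on your own machine. The `append_session_link` helper, the footer wording, and `report.md` are hypothetical.

```bash theme={null}
#!/bin/bash
# Hypothetical helper: appends the session URL to the file passed as $1.
append_session_link() {
  local id="${CLAUDE_CODE_REMOTE_SESSION_ID:-}"
  # Leave the file alone when there is no session ID.
  [ -n "$id" ] || return 0
  # Swap a leading cse_ for session_.
  id=$(printf '%s\n' "$id" | sed 's/^cse_/session_/')
  printf '\nGenerated in https://claude.ai/code/%s\n' "$id" >> "$1"
}
```

Call `append_session_link report.md` after the script writes the report.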

### Run tests, start services, and add packages

Ask Claude to run tests or start services in the session's VM.

#### Run tests

To run tests, ask Claude in your prompt, like "fix the failing tests in `tests/`" or "run pytest after each change." Test runners that come with the [pre-installed toolchains](#installed-tools), like `pytest` and `cargo test`, work without additional setup.

#### Start services

PostgreSQL and Redis are pre-installed but not running by default. Ask Claude to start whichever you need. It runs these commands:

```bash theme={null}
service postgresql start
```

```bash theme={null}
service redis-server start
```
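
A service might not accept connections the moment its start command returns, so tests that run right away can fail. This sketch polls each service until it responds. It assumes `pg_isready` and `redis-cli` are on `PATH`. The `wait_for` and `start_services` helpers and the limit of 30 attempts are hypothetical.

```bash theme={null}
#!/bin/bash
# Hypothetical helper: retries a command once per second.
# Arguments: number of attempts, then the command to run.
wait_for() {
  local tries="$1"
  shift
  while [ "$tries" -gt 0 ]; do
    "$@" >/dev/null 2>&1 && return 0
    tries=$((tries - 1))
    sleep 1
  done
  return 1
}

# Assumption: pg_isready and redis-cli are installed with the servers.
start_services() {
  service postgresql start && wait_for 30 pg_isready || return 1
  service redis-server start && wait_for 30 redis-cli ping || return 1
  echo "services ready"
}
```

Run `start_services && pytest` so the tests start only after both services respond.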

Docker is available for running containerized services. Ask Claude to run `docker compose up` to start your project's services. Network access to pull images follows your environment's [access level](#access-levels), and the [default allowlist](#default-allowed-domains) includes Docker Hub and other common registries.

If your images are large or slow to pull, add `docker compose pull` or `docker compose build` to your [setup script](#setup-scripts). The [environment cache](#environment-caching) keeps the pulled images, so each new session has them on disk. The cache stores files only, not running processes, so Claude still starts the containers each session.
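
You can also pull images by name in the setup script. This sketch logs a failed pull and never exits non-zero. The `prefetch_images` helper and the image names are hypothetical.

```bash theme={null}
#!/bin/bash
# Hypothetical helper: pulls images so the environment cache can keep them.
prefetch_images() {
  local image
  for image in "$@"; do
    docker pull --quiet "$image" || echo "pull failed: $image" >&2
  done
  return 0
}

# Example image names. Replace them with the images your project uses.
prefetch_images nginx:stable rabbitmq:3
```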

#### Add packages

To add packages that aren't pre-installed, use a [setup script](#setup-scripts). You can also ask Claude to install packages mid-session, but those installs don't carry over to other sessions.

### Resource limits

Cloud sessions in Anthropic-hosted environments run with approximate resource ceilings that may change over time:

* 4 vCPUs
* 16 GB of RAM
* 30 GB of disk

The VM may stop tasks that need significantly more memory, such as large build jobs or memory-intensive tests. For workloads beyond these limits, use [Remote Control](/docs/en/remote-control) to run Claude Code on your own hardware, or run cloud sessions in a [self-hosted environment](/docs/en/self-hosted-environments) on compute your organization operates.
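
Because the ceilings can change, you can ask Claude to read what the current VM reports before a heavy job. This sketch uses standard Linux sources, and the `report_resources` helper is hypothetical. The reported numbers might differ from the approximate ceilings.

```bash theme={null}
#!/bin/bash
# Hypothetical helper: prints the CPU count, total memory, and free disk space.
report_resources() {
  echo "CPUs: $(nproc)"
  # MemTotal and df -Pk both report KiB; 1048576 KiB is 1 GiB.
  awk '/^MemTotal:/ { printf "RAM: %.1f GiB\n", $2 / 1048576 }' /proc/meminfo
  df -Pk / | awk 'NR == 2 { printf "Disk free on /: %.1f GiB\n", $4 / 1048576 }'
}

report_resources
```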

### Time limits

In Anthropic-hosted environments, these time limits apply to long-running work in a cloud session, such as a build, an install, or a test run. Each entry links to the section that defines the limit.

* **Commands Claude runs**: a cloud environment doesn't set its own command timeout, so the Bash tool's defaults apply. Claude waits 2 minutes for a foreground command by default and can ask for up to 10 minutes.

  When a command reaches its [timeout](/docs/en/tools-reference#timeout-and-output-limits), Claude Code can [move it to the background](/docs/en/tools-reference#foreground-commands-that-move-to-the-background). A command moved this way can keep running until Claude Code stops it at its [background time limit](/docs/en/tools-reference#time-limit-for-background-commands). Setting `BASH_DEFAULT_TIMEOUT_MS` above `1800000` milliseconds (30 minutes) lengthens that limit as well as the foreground default.
* **SessionStart hooks**: Claude Code cancels a `command` hook after 600 seconds unless you set [`timeout`](/docs/en/hooks#common-fields), in seconds, on the hook entry. Claude Code doesn't enforce the timeout on a hook you run with [`async: true`](/docs/en/hooks#run-hooks-in-the-background).
* **Setup script**: a script that takes longer than roughly five minutes isn't cached. [Script requirements](#script-requirements) covers how to stay under that.
* **Idle sessions**: after a few minutes without activity, a session's VM pauses with its files saved, and a paused VM can later be reclaimed. [Set environment variables](#set-environment-variables) describes what a session picks up in each case, and [Environment expired](/docs/en/claude-code-on-the-web#environment-expired) covers how to reopen a session whose VM was reclaimed. A paused VM in a personal environment can't restart if your organization [turned off personal environments](#turn-off-personal-environments).
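
To give a slow SessionStart hook more than the default 600 seconds, set `timeout` on its entry. This sketch prints a settings fragment that you can merge into your repo's `.claude/settings.json`. The `print_hook_settings` helper, the `scripts/install-deps.sh` path, and the 900-second value are hypothetical, so check the structure against the [hooks reference](/docs/en/hooks#common-fields).

```bash theme={null}
#!/bin/bash
# Hypothetical helper: prints a SessionStart hook with a longer timeout.
# Assumption: scripts/install-deps.sh is an executable script in your repo.
# The quoted EOF keeps the shell from expanding $CLAUDE_PROJECT_DIR here.
print_hook_settings() {
  cat <<'EOF'
{
  "hooks": {
    "SessionStart": [
      {
        "hooks": [
          {
            "type": "command",
            "command": "\"$CLAUDE_PROJECT_DIR\"/scripts/install-deps.sh",
            "timeout": 900
          }
        ]
      }
    ]
  }
}
EOF
}

print_hook_settings
```

The hook's `timeout` is in seconds, unlike the Bash timeout variables, which are in milliseconds.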

To raise the command timeouts for an environment's sessions, add [`BASH_DEFAULT_TIMEOUT_MS` and `BASH_MAX_TIMEOUT_MS`](/docs/en/env-vars#variables) to its [environment variables](#set-environment-variables). Both take milliseconds. For example, `BASH_DEFAULT_TIMEOUT_MS=600000` makes 10 minutes the default.
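
To avoid an off-by-a-zero mistake, you can compute both values from minutes. This sketch assumes the variables field takes `KEY=value` lines. The `minutes_to_ms` helper and the 10- and 20-minute choices are hypothetical.

```bash theme={null}
#!/bin/bash
# Hypothetical helper: 1 minute = 60 seconds = 60,000 milliseconds.
minutes_to_ms() {
  echo $(($1 * 60 * 1000))
}

# Example choices: a 10-minute default and a 20-minute maximum.
echo "BASH_DEFAULT_TIMEOUT_MS=$(minutes_to_ms 10)"  # BASH_DEFAULT_TIMEOUT_MS=600000
echo "BASH_MAX_TIMEOUT_MS=$(minutes_to_ms 20)"      # BASH_MAX_TIMEOUT_MS=1200000
```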

## Setup scripts

A setup script is a Bash script that runs when a new cloud session starts, before Claude Code launches. Use setup scripts to install dependencies, configure tools, or fetch anything the session needs that isn't pre-installed.

Scripts run as root on Ubuntu 24.04, so `apt install` and most language package managers work.

### Add a setup script

To add a setup script to your own environment, you can type or paste it, or load a text file such as `setup.sh`. [Add or edit the environment](#configure-your-environment) and select the **Setup script** row. Enter the script in the box that opens, or select **Choose file** to replace the box's contents with the text of a file up to 64 KB. Then select **Add environment** or **Save changes**.

This example installs [ShellCheck](https://www.shellcheck.net/), which isn't pre-installed.

```bash theme={null}
#!/bin/bash
# Refresh the package index, then install without prompting
apt update && apt install -y shellcheck
```

### Script requirements

A setup script has four constraints to write around:

* **Exit zero**: if the script exits non-zero, the session [fails to start](/docs/en/web-quickstart#setup-script-failed) or starts without whatever the script failed to install. Append `|| true` to non-critical commands so an intermittent install failure doesn't fail the script.
* **Finish within five minutes**: keep the script's total runtime under roughly five minutes so the [environment cache](#environment-caching) can build. When setup takes longer than that, the environment isn't cached. Run independent installs in parallel with `&` and `wait`, and move any single download that won't fit into a [SessionStart hook](#setup-scripts-vs-sessionstart-hooks) that launches it in the background. If new sessions stall or fail during setup, see [New sessions hang or time out during setup](/docs/en/web-quickstart#new-sessions-hang-or-time-out-during-setup).
* **Network access for installs**: package installs need to reach registries. The default **Limited** level with **Allow package managers** checked covers [common package registries](#default-allowed-domains) including npm, PyPI, RubyGems, and crates.io. With **None** network access, registry installs that don't [use a network secret](#use-an-api-key-in-a-setup-script) fail.
* **The environment's variables aren't set yet**: the script runs before the session sets the environment's [environment variables](#set-environment-variables). Set any value the script needs in the script itself. For an API key or token, first check whether you can [use a network secret](#use-an-api-key-in-a-setup-script).
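
The exit-code and runtime constraints interact: `wait` with no arguments returns zero even when a background job failed. This sketch runs independent commands in parallel and waits on each process ID so a failure isn't lost. The `run_parallel` helper and the package names in the commented calls are hypothetical.

```bash theme={null}
#!/bin/bash
# Hypothetical helper: runs each argument as a shell command in parallel
# and returns non-zero if any of them failed.
run_parallel() {
  local cmd pid pids="" failed=0
  for cmd in "$@"; do
    sh -c "$cmd" &
    pids="$pids $!"
  done
  # Waiting on a specific PID returns that job's exit status.
  for pid in $pids; do
    wait "$pid" || failed=1
  done
  return "$failed"
}

# Example calls with placeholder package names:
# run_parallel 'apt update && apt install -y shellcheck' 'pip install example-tool' || exit 1
# run_parallel 'npm install -g example-cli' 'cargo install example-crate' || true
```

Use `|| exit 1` for installs the session needs and `|| true` for optional ones. Keep all `apt` commands in one job, because parallel `apt` runs compete for the same package lock.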

### Use an API key in a setup script

If a setup script command needs an API key or token, [add a network secret](#add-network-secrets) for the host it calls and put `with-network-secrets` before the command. If the command honors `HTTPS_PROXY`, as `npm` and `curl` do, its HTTPS requests to that host get the secret. Some hosts, such as `registry.npmjs.org`, [don't get a secret](#requests-that-never-get-the-credential).

> [!WARNING]
>
> The command and the programs it starts, such as a package's install scripts, can make requests with any of the environment's network secrets and with the session's [GitHub access](#github-proxy).

This script installs a tool from a company's own registry, using the secret saved for `npm.example.com`. Some sessions start without `with-network-secrets`, so the script checks for it first:

```bash theme={null}
#!/bin/bash
if command -v with-network-secrets; then
  with-network-secrets npm install -g @example/cli --registry https://npm.example.com
fi
```

If the script skipped the install, ask Claude to try the install command in the session, without `with-network-secrets`.

When your script contains `with-network-secrets`, new sessions can start more slowly, because they can [run the script again](#environment-caching).
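
If several steps need a secret, one option is to wrap the check in a small helper that records each step it skipped or that failed, so you know which commands to ask Claude to retry. This is a sketch, not a built-in feature: `secret_step`, the log path, and `files.example.com` are hypothetical, and it assumes you saved a secret for each host and that the session can read the log file.

```bash theme={null}
#!/bin/bash

# Hypothetical log location. Start it empty, because the script can run again
log=/tmp/setup-steps.log
: > "$log"

# Hypothetical helper: run a command with network secrets when they're available,
# and log the command instead of failing the script when it's skipped or fails
secret_step() {
  if ! command -v with-network-secrets >/dev/null; then
    echo "skipped: $*" >> "$log"
  elif ! with-network-secrets "$@"; then
    echo "failed: $*" >> "$log"
  fi
}

secret_step npm install -g @example/cli --registry https://npm.example.com
# Hypothetical host and file name
secret_step curl -fsS -o /tmp/example-tool.tar.gz https://files.example.com/example-tool.tar.gz
```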

### Environment caching

The setup script runs the first time you start a session in an environment. When setup completes within [roughly five minutes](#script-requirements), Anthropic snapshots the filesystem and reuses that snapshot as the starting point for later sessions. New sessions start with your dependencies, tools, and Docker images already on disk, and skip the setup script step. This keeps startup fast even when the script installs large toolchains or pulls container images. If setup takes longer than roughly five minutes, the environment isn't cached.

> [!NOTE]
>
> If your script contains [`with-network-secrets`](#use-an-api-key-in-a-setup-script), the script can run again in each new session.

The cache is a filesystem snapshot, so it keeps what the setup script writes to disk and loses anything that was only running. Packages you install, Docker images you pull, and files you write all carry over. A database the script started, a `docker compose up` stack, or any other background process doesn't; start those per session by asking Claude or with a [SessionStart hook](#setup-scripts-vs-sessionstart-hooks).
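
For example, a SessionStart hook could run a script like this sketch to start a Compose stack in each cloud session. It assumes your repository has a Compose file at its root and that the Docker daemon is available when the hook runs; `start_services` is a hypothetical name.

```bash theme={null}
#!/bin/bash

# Hypothetical helper: start the repository's containers in cloud sessions only
start_services() {
  if [ "${CLAUDE_CODE_REMOTE:-}" != "true" ]; then
    return 0
  fi

  # Assumption: the Compose file is at the repository root
  cd "$CLAUDE_PROJECT_DIR" || return 1

  # -d starts the containers in the background so the hook can return
  docker compose up -d
}

start_services
```

If the setup script already pulled the images, they come from the cached filesystem and only the containers need to start.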

The setup script runs again to rebuild the cache in cases such as these:

* You change the environment's setup script or allowed network hosts
* The cache expires, after roughly two days

In an Anthropic-hosted environment, the setup script doesn't run when a session's VM is [restored after being idle](#set-environment-variables). A change to the script reaches an existing hosted session only after its VM is [reclaimed](/docs/en/claude-code-on-the-web#environment-expired) and rebuilt. To apply a change right away, run the commands in the session or start a new session.

You don't need to enable caching or manage snapshots yourself.

### Setup scripts vs. SessionStart hooks

Use a setup script to provision the VM itself: toolchains and CLI tools that aren't [pre-installed](#installed-tools). Use a [SessionStart hook](/docs/en/hooks#sessionstart) for project setup that should run everywhere, cloud and local, like `npm install`.

Setup scripts and SessionStart hooks run in a fixed order when a cloud session starts. The table compares where you configure them, when they run, and where they run.

| | Setup scripts | SessionStart hooks |
| - | - | - |
| **Where you configure them** | The environment dialog at [claude.ai/code](https://claude.ai/code), plus the **Cloud environments** admin page for [shared environments](#organization-shared-environments) | A [settings file](/docs/en/settings#where-settings-live) such as your repo's `.claude/settings.json`; see [What carries over from your setup](#what-carries-over-from-your-setup) for which files reach a cloud session |
| **When they run** | Before Claude Code launches; skipped when a [cached environment](#environment-caching) exists | After Claude Code launches, in every session, including resumed sessions |
| **Where they run** | Cloud sessions only | Local and cloud sessions |

SessionStart hooks in your user-level `~/.claude/settings.json` stay on your machine. Which hooks run in a cloud session depends on the environment:

* **Anthropic-hosted environment**: Claude Code runs hooks from your organization's [server-managed settings](/docs/en/server-managed-settings). Some sessions don't receive those settings, such as [Claude Tag](https://claude.com/docs/claude-tag/overview) sessions. For the repository's hooks, see [What carries over from your setup](#what-carries-over-from-your-setup).
* **[Self-hosted environment](/docs/en/self-hosted-environments-configuration#permissions-and-tool-approval)**: Claude Code also runs the hooks the operator seeded from the runner host's `~/.claude/`, and the hooks in the runner image's managed settings file when that file is one of the [managed sources Claude Code applies](/docs/en/managed-settings#how-claude-code-combines-managed-sources).

### Install dependencies with a SessionStart hook

To install dependencies only in cloud sessions, pair a SessionStart hook with a script that checks where it's running. This approach doesn't apply to a [project](/docs/en/claude-projects#what-threads-pick-up-from-your-repositories)'s threads.

First, add a SessionStart hook to your repo's `.claude/settings.json`. This configuration tells Claude Code to run `scripts/install_pkgs.sh` from your repository whenever a session starts or resumes:

```json theme={null}
{
  "hooks": {
    "SessionStart": [
      {
        "matcher": "startup|resume",
        "hooks": [
          {
            "type": "command",
            "command": "bash \"$CLAUDE_PROJECT_DIR\"/scripts/install_pkgs.sh"
          }
        ]
      }
    ]
  }
}
```

The `matcher` limits the hook to the `startup` and `resume` events, and `$CLAUDE_PROJECT_DIR` resolves to the repository root, so the hook finds the script regardless of the session's working directory.

Next, create the script at `scripts/install_pkgs.sh`. Outside the cloud, it exits immediately. In a cloud session, it installs your dependencies, and it skips `npm install` when `package.json`, `package-lock.json`, and the script itself are unchanged since the last successful install:

```bash theme={null}
#!/bin/bash

if [ "$CLAUDE_CODE_REMOTE" != "true" ]; then
  exit 0
fi

cd "$CLAUDE_PROJECT_DIR" || exit 1
hashes=node_modules/.install_pkgs.sha256

if ! sha256sum --check --status "$hashes" 2>/dev/null; then
  # Delete the old hashes first, so a failed install runs again next time
  rm -f "$hashes"
  if npm install; then
    sha256sum scripts/install_pkgs.sh package.json package-lock.json > "$hashes" || rm -f "$hashes"
  fi
fi

# pip skips requirements that are already satisfied
pip install -r requirements.txt
exit 0
```

The `CLAUDE_CODE_REMOTE` check scopes the install to cloud sessions. The variable is `true` in the session VM's environment and never `true` locally, so on your laptop the script exits before installing anything.

To confirm `npm install` succeeded, start a cloud session and ask Claude to show `node_modules/.install_pkgs.sha256`. The file lists a hash for each of the three files. If the file is missing, ask Claude to run `npm install` and report the error.
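
To check that the recorded hashes still match your files as well, you could ask Claude to run something like this sketch from the repository root. `verify_install` is a hypothetical name.

```bash theme={null}
#!/bin/bash

# Hypothetical helper: fail if no install was recorded or a hashed file changed
verify_install() {
  local hashes=node_modules/.install_pkgs.sha256
  if [ ! -f "$hashes" ]; then
    echo "no successful install recorded"
    return 1
  fi
  # Prints a result for each file and exits non-zero on a mismatch
  sha256sum --check "$hashes"
}

verify_install || echo "run npm install and check its output"
```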

> [!NOTE]
>
> If `npm install` reads other files, such as a workspace's `package.json`, an `.npmrc`, or your `postinstall` script's inputs, add them to the `sha256sum` command that saves the hashes. Otherwise, you keep the old packages after one of those files changes.
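
`sha256sum --check` verifies only the files already listed in the hash file, so it doesn't notice a file you add later, such as a new workspace. One alternative, sketched here, recomputes the full list of hashes and compares it with the saved list. It assumes your workspaces live under `packages/`; `current_hashes` and `install_if_changed` are hypothetical names.

```bash theme={null}
#!/bin/bash

hashes=node_modules/.install_pkgs.sha256

# Hypothetical helper: print a hash for each input file that exists.
# Assumption: workspaces live under packages/
current_hashes() {
  local f
  for f in scripts/install_pkgs.sh package.json package-lock.json .npmrc packages/*/package.json; do
    if [ -f "$f" ]; then
      sha256sum "$f"
    fi
  done
}

# Hypothetical helper: reinstall when an input file is added, removed, or changed
install_if_changed() {
  if [ "$(current_hashes)" != "$(cat "$hashes" 2>/dev/null)" ]; then
    # Delete the old hashes first, so a failed install runs again next time
    rm -f "$hashes"
    if npm install; then
      mkdir -p node_modules
      current_hashes > "$hashes"
    fi
  fi
}

if [ "${CLAUDE_CODE_REMOTE:-}" = "true" ]; then
  cd "$CLAUDE_PROJECT_DIR" && install_if_changed
fi
```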

#### SessionStart hook limitations in cloud sessions

SessionStart hooks behave the same in the cloud as they do locally, with these caveats:

* **One repository per session**: in an Anthropic-hosted environment, a session with several repositories doesn't load hooks from any repository's `.claude/settings.json`, so a SessionStart hook you define there doesn't run. Install dependencies for those sessions with a [setup script](#setup-scripts) instead. For a self-hosted environment, see [which repository's settings apply](/docs/en/self-hosted-environments-configuration#repository-settings-in-sessions-with-several-repositories).
* **Not in a project's cloud threads**: a cloud thread in a [project](/docs/en/claude-projects#what-threads-pick-up-from-your-repositories) doesn't run hooks from a repository's `.claude/settings.json`. In an Anthropic-hosted environment, install dependencies for threads with a [setup script](#setup-scripts). In a self-hosted environment, use a hook in the [runner host's settings](/docs/en/self-hosted-environments-configuration#apply-a-hook-or-rule-across-sessions) instead.
* **Requires network access**: install commands need to reach [package registries](#default-allowed-domains). If your environment uses **None** network access, these hooks fail.
* **Proxy compatibility**: some package managers, such as Bun, don't work correctly with the [security proxy](#security-proxy) in Anthropic-hosted environments. Outbound traffic from the session's VM passes through that proxy.
* **Adds startup latency**: hooks run each time a session starts or resumes, unlike setup scripts, which benefit from [environment caching](#environment-caching). Keep install scripts fast by skipping work that's already done, the way the [dependency install script](#install-dependencies-with-a-sessionstart-hook) does.
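
To keep a large download from delaying startup, a hook can launch it in the background and skip it once the file exists. This is a minimal sketch: the URL, the destination path, and `fetch_in_background` are hypothetical, and it assumes your environment's network access allows the host.

```bash theme={null}
#!/bin/bash

# Hypothetical helper: download $1 to $2 without blocking the hook
fetch_in_background() {
  local url=$1 dest=$2

  # Skip work that's already done
  if [ -f "$dest" ]; then
    return 0
  fi
  mkdir -p "$(dirname "$dest")"

  # Write to a temporary name, then rename it, so a partial download never looks complete.
  # Detach from the hook's input and output so the hook can return right away
  nohup bash -c 'curl -fsSL -o "$2.part" "$1" && mv "$2.part" "$2"' _ "$url" "$dest" \
    </dev/null >/dev/null 2>&1 &
}

if [ "${CLAUDE_CODE_REMOTE:-}" = "true" ]; then
  # Hypothetical URL and destination
  fetch_in_background https://example.com/large-dataset.tar.gz "$HOME/.cache/large-dataset.tar.gz"
fi
```

The file may not be ready when Claude starts working, so anything that needs it should check that it exists first.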

### Customize the base image

In an Anthropic-hosted environment, use a setup script to install what you need on top of the [provided image](#installed-tools). You can also run your own image as a container alongside Claude with `docker compose`. You can't replace the base image entirely.
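
For example, a setup script along these lines could write a Compose file for your image and pull the image so it lands in the environment cache. The directory, the `toolchain` service name, and the `ghcr.io/example/toolchain` image are hypothetical, and the sketch assumes the image is public.

```bash theme={null}
#!/bin/bash

# Hypothetical location for the Compose file
dir="$HOME/example-toolchain"
mkdir -p "$dir"

# Hypothetical service name and image
cat > "$dir/compose.yaml" <<'EOF'
services:
  toolchain:
    image: ghcr.io/example/toolchain:latest
EOF

# Pull now so the image is on disk. || true treats a failed pull as non-critical
docker compose -f "$dir/compose.yaml" pull || true
```

In the session, assuming it uses the same home directory as the setup script and the image includes `make`, Claude could then run a command inside the image with `docker compose -f ~/example-toolchain/compose.yaml run --rm -v "$PWD":/work -w /work toolchain make test`.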

## Default allowed domains

If your organization has the unified HIPAA configuration applied, see [Network access with the unified HIPAA configuration](#network-access-with-the-unified-hipaa-configuration) for the domains that sessions can reach.

When the **Allow package managers** checkbox is checked under **Limited** network access, as it is in a new environment, sessions can reach the following domains.

> [accordion] Anthropic services
>
> * api.anthropic.com
> * docs.claude.com
> * platform.claude.com
> * code.claude.com
> * claude.ai
> * claude.com
> * support.claude.com
> * anthropic.com
> * [www.anthropic.com](http://www.anthropic.com)

> [accordion] Version control
>
> * github.com
> * [www.github.com](http://www.github.com)
> * api.github.com
> * npm.pkg.github.com
> * raw.githubusercontent.com
> * pkg-npm.githubusercontent.com
> * objects.githubusercontent.com
> * release-assets.githubusercontent.com
> * codeload.github.com
> * avatars.githubusercontent.com
> * camo.githubusercontent.com
> * gist.github.com
> * gitlab.com
> * [www.gitlab.com](http://www.gitlab.com)
> * registry.gitlab.com
> * bitbucket.org
> * [www.bitbucket.org](http://www.bitbucket.org)
> * api.bitbucket.org

> [accordion] Container registries
>
> * registry-1.docker.io
> * auth.docker.io
> * index.docker.io
> * hub.docker.com
> * [www.docker.com](http://www.docker.com)
> * production.cloudflare.docker.com
> * production.cloudfront.docker.com
> * download.docker.com
> * gcr.io
> * \*.gcr.io
> * ghcr.io
> * mcr.microsoft.com
> * \*.data.mcr.microsoft.com
> * public.ecr.aws

> [accordion] Cloud platforms
>
> * cloud.google.com
> * accounts.google.com
> * gcloud.google.com
> * \*.googleapis.com
> * storage.googleapis.com
> * compute.googleapis.com
> * container.googleapis.com
> * azure.com
> * portal.azure.com
> * microsoft.com
> * [www.microsoft.com](http://www.microsoft.com)
> * \*.microsoftonline.com
> * packages.microsoft.com
> * dotnet.microsoft.com
> * dot.net
> * visualstudio.com
> * dev.azure.com
> * \*.amazonaws.com
> * \*.api.aws
> * oracle.com
> * [www.oracle.com](http://www.oracle.com)
> * java.com
> * [www.java.com](http://www.java.com)
> * java.net
> * [www.java.net](http://www.java.net)
> * download.oracle.com
> * yum.oracle.com
> * \*.r2.cloudflarestorage.com

> [accordion] JavaScript and Node package managers
>
> * registry.npmjs.org
> * [www.npmjs.com](http://www.npmjs.com)
> * [www.npmjs.org](http://www.npmjs.org)
> * npmjs.com
> * npmjs.org
> * yarnpkg.com
> * registry.yarnpkg.com
> * jsr.io
> * npm.jsr.io

> [accordion] Python package managers
>
> * pypi.org
> * [www.pypi.org](http://www.pypi.org)
> * files.pythonhosted.org
> * pythonhosted.org
> * test.pypi.org
> * pypi.python.org
> * pypa.io
> * [www.pypa.io](http://www.pypa.io)

> [accordion] Ruby package managers
>
> * rubygems.org
> * [www.rubygems.org](http://www.rubygems.org)
> * api.rubygems.org
> * index.rubygems.org
> * ruby-lang.org
> * [www.ruby-lang.org](http://www.ruby-lang.org)
> * rubyforge.org
> * [www.rubyforge.org](http://www.rubyforge.org)
> * rubyonrails.org
> * [www.rubyonrails.org](http://www.rubyonrails.org)
> * rvm.io
> * get.rvm.io

> [accordion] Rust package managers
>
> * crates.io
> * [www.crates.io](http://www.crates.io)
> * index.crates.io
> * static.crates.io
> * rustup.rs
> * static.rust-lang.org
> * [www.rust-lang.org](http://www.rust-lang.org)

> [accordion] Go package managers
>
> * proxy.golang.org
> * sum.golang.org
> * index.golang.org
> * golang.org
> * [www.golang.org](http://www.golang.org)
> * goproxy.io
> * pkg.go.dev
>
> If `go get` fails for a module even though these hosts are allowed, see [Fix a Go module that fails to download](#fix-a-go-module-that-fails-to-download).

> [accordion] JVM package managers
>
> * maven.org
> * repo.maven.org
> * central.maven.org
> * repo1.maven.org
> * repo.maven.apache.org
> * maven.google.com
> * jcenter.bintray.com
> * gradle.org
> * [www.gradle.org](http://www.gradle.org)
> * services.gradle.org
> * plugins.gradle.org
> * plugins-artifacts.gradle.org
> * kotlinlang.org
> * [www.kotlinlang.org](http://www.kotlinlang.org)
> * spring.io
> * repo.spring.io

> [accordion] Other package managers
>
> * packagist.org (PHP Composer)
> * [www.packagist.org](http://www.packagist.org)
> * repo.packagist.org
> * nuget.org (.NET NuGet)
> * [www.nuget.org](http://www.nuget.org)
> * api.nuget.org
> * pub.dev (Dart/Flutter)
> * api.pub.dev
> * hex.pm (Elixir/Erlang)
> * [www.hex.pm](http://www.hex.pm)
> * cpan.org (Perl CPAN)
> * [www.cpan.org](http://www.cpan.org)
> * metacpan.org
> * [www.metacpan.org](http://www.metacpan.org)
> * api.metacpan.org
> * cocoapods.org (iOS/macOS)
> * [www.cocoapods.org](http://www.cocoapods.org)
> * cdn.cocoapods.org
> * haskell.org
> * [www.haskell.org](http://www.haskell.org)
> * hackage.haskell.org
> * swift.org
> * [www.swift.org](http://www.swift.org)

> [accordion] Linux distributions
>
> * archive.ubuntu.com
> * security.ubuntu.com
> * ubuntu.com
> * [www.ubuntu.com](http://www.ubuntu.com)
> * \*.ubuntu.com
> * ppa.launchpad.net
> * launchpad.net
> * [www.launchpad.net](http://www.launchpad.net)
> * \*.nixos.org

> [accordion] Development tools and platforms
>
> * dl.k8s.io (Kubernetes)
> * pkgs.k8s.io
> * k8s.io
> * [www.k8s.io](http://www.k8s.io)
> * releases.hashicorp.com (HashiCorp)
> * apt.releases.hashicorp.com
> * rpm.releases.hashicorp.com
> * archive.releases.hashicorp.com
> * hashicorp.com
> * [www.hashicorp.com](http://www.hashicorp.com)
> * repo.anaconda.com (Anaconda/Conda)
> * conda.anaconda.org
> * anaconda.org
> * [www.anaconda.com](http://www.anaconda.com)
> * anaconda.com
> * continuum.io
> * apache.org (Apache)
> * [www.apache.org](http://www.apache.org)
> * archive.apache.org
> * downloads.apache.org
> * eclipse.org (Eclipse)
> * [www.eclipse.org](http://www.eclipse.org)
> * download.eclipse.org
> * nodejs.org (Node.js)
> * [www.nodejs.org](http://www.nodejs.org)
> * developer.apple.com
> * developer.android.com
> * pkg.stainless.com
> * binaries.prisma.sh

> [accordion] Cloud services and monitoring
>
> * http-intake.logs.datadoghq.com
> * \*.datadoghq.com
> * \*.datadoghq.eu
> * api.honeycomb.io

> [accordion] Content delivery and mirrors
>
> * sourceforge.net
> * \*.sourceforge.net
> * packagecloud.io
> * \*.packagecloud.io
> * fonts.googleapis.com
> * fonts.gstatic.com

> [accordion] Schema and configuration
>
> * json-schema.org
> * [www.json-schema.org](http://www.json-schema.org)
> * json.schemastore.org
> * [www.schemastore.org](http://www.schemastore.org)

> [accordion] Model Context Protocol
>
> * \*.modelcontextprotocol.io
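
To see whether a session can reach a particular host, you could ask Claude to run a rough check like this sketch. `check_host` and the `check_hosts.sh` file name are hypothetical.

```bash theme={null}
#!/bin/bash

# Hypothetical helper: print the host and the HTTP status of a request to it
check_host() {
  local code
  # curl reports 000 when it gets no HTTP response
  code=$(curl -s -o /dev/null -w '%{http_code}' --max-time 10 "https://$1/") || true
  echo "$1 ${code:-000}"
}

# Usage: bash check_hosts.sh registry.npmjs.org pypi.org
for host in "$@"; do
  check_host "$host"
done
```

Treat the result as a hint: an error status can come from the host itself or from a proxy in between, so compare it with the result for a host on this list.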

## Related resources

* [Cloud sessions reference](/docs/en/claude-code-on-the-web): start, manage, and share cloud sessions
* [Cloud sessions quickstart](/docs/en/web-quickstart): connect GitHub and start your first cloud session
* [Claude Tag](https://claude.com/docs/claude-tag/overview): sessions Claude starts from Slack run in the same environments
* [Cloud scheduled tasks](/docs/en/routines): scheduled runs use the same environments and network access levels
* [Remote Control](/docs/en/remote-control): run sessions on your own machine's network and files instead
* [Self-hosted environments](/docs/en/self-hosted-environments): run cloud sessions on your organization's own infrastructure
* [SessionStart hooks](/docs/en/hooks#sessionstart): repo-committed setup that runs in local and cloud sessions
* [Server-managed settings](/docs/en/server-managed-settings): organization policy delivered from the admin console