# Run Claude Code behind a corporate launcher
Source: https://code.claude.com/docs/en/corporate-launcher

Use `CLAUDE_CODE_PROCESS_WRAPPER` or the `processWrapper` setting to route the processes Claude Code starts from its own binary, including the background service and every agent view session, through a required launcher.

Some organizations require every process on a workstation to start through a mandatory launcher. The launcher applies the sandbox, network controls, or credential injection that the company's security posture depends on, and a binary that starts without it is a policy violation.

`CLAUDE_CODE_PROCESS_WRAPPER` starts every process Claude Code launches from its own binary through your launcher: the [background service](/docs/en/agent-view#the-supervisor-process), every session it hosts in [agent view](/docs/en/agent-view), and Claude Code's relaunches after an update. Set it to your launcher's absolute path, and Claude Code runs the launcher with the Claude Code command as its arguments.

A launcher that wraps the `claude` command on your `PATH` can't reach the background service or the sessions it hosts, because they start from the binary's direct path without looking up `claude`.

> [!NOTE]
>
> `CLAUDE_CODE_PROCESS_WRAPPER` requires Claude Code v2.1.208 or later; earlier versions ignore the variable and start every process unwrapped. The equivalent [`processWrapper` setting](/docs/en/settings-reference#processwrapper) requires v2.1.210 or later; earlier versions ignore it as an unknown key, apply no launcher, and report no error.
>
> After deploying either form, use the [Verify step](#set-up-the-launcher) to confirm the running version applies it.
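Because older versions skip the launcher silently, a rollout script can compare the installed version against these minimums first. This is a minimal sketch: `version_ge` is a hypothetical helper, and it assumes a plain `major.minor.patch` version string.

```bash
#!/bin/sh
# Hypothetical helper: succeed when version $1 is at least version $2.
# Assumes both values are plain major.minor.patch strings.
version_ge() {
  awk -v a="$1" -v b="$2" 'BEGIN {
    split(a, x, "."); split(b, y, ".")
    # Compare each component numerically, most significant first.
    for (i = 1; i <= 3; i++) {
      if (x[i] + 0 > y[i] + 0) exit 0
      if (x[i] + 0 < y[i] + 0) exit 1
    }
    exit 0
  }'
}

version_ge 2.1.209 2.1.208 && echo "variable supported"
version_ge 2.1.209 2.1.210 || echo "processWrapper setting ignored"
```

Assuming `claude --version` prints the version number as its first word, `version_ge "$(claude --version | cut -d' ' -f1)" 2.1.210` checks the local installation.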

## What the launcher covers

With `CLAUDE_CODE_PROCESS_WRAPPER` set, Claude Code starts each of the following processes through your launcher:

* The background service that `claude agents` and background sessions start on demand.
* The terminal host and the Claude Code session inside every agent view row, including the warm standby sessions the service keeps ready.
* Sessions the service respawns after an update or a crash.
* The relaunch Claude Code performs of itself to finish installing an update, including agent view's restart-for-update action.
* The session processes that [Remote Control](/docs/en/remote-control) starts. Requires Claude Code v2.1.210 or later.
* The split-pane teammate sessions that [agent teams](/docs/en/agent-teams) start in tmux or iTerm2. Teammate panes are interactive rather than background processes, but Claude Code starts them from its own binary, so the launcher covers them. Requires Claude Code v2.1.210 or later.

On Windows, the variable is ignored: the launcher contract depends on `exec`, which Windows doesn't support. A Windows machine with the variable set runs every process unwrapped and keeps working, and the only signal is a warning in the [debug log](/docs/en/troubleshooting). If your launcher policy covers Windows, the variable doesn't satisfy it there: count Windows machines as unwrapped when you plan the rollout.

### Processes that start outside the launcher

The following processes don't start through the launcher:

* A session you start yourself in a terminal, which runs however you invoked it. To cover these sessions, put a script named `claude` in a directory earlier on `PATH` that runs your launcher with the real binary; don't replace the managed symlink. The background service and its sessions start without a `PATH` lookup, so the two launchers don't stack there.
* A session opened from a `claude-cli://` deep link, which starts in a new terminal without your launcher. To prevent deep links from opening sessions for a new user, set [`disableDeepLinkRegistration`](/docs/en/settings-reference#disabledeeplinkregistration) to `"disable"` before that user first runs Claude Code. For a user who already has a [registered handler](/docs/en/deep-links#registration-and-supported-platforms), deep links keep opening sessions, because the setting doesn't remove the handler.
* The relaunch that `--worktree` combined with `--tmux` performs: the terminal multiplexer starts that pane, not Claude Code's binary.
* The native-messaging host that [Claude in Chrome](/docs/en/chrome) registers: the browser starts it, not Claude Code's binary.

The VS Code extension's chat panel also starts outside the launcher. To include it, set [`claudeProcessWrapper`](/docs/en/vs-code-settings#startup-settings) in VS Code's user or remote settings to the launcher's path, or to a script that adds the launcher's arguments. The setting also [changes other behavior](/docs/en/vs-code-settings#run-your-own-claude-code-binary), such as the starting permission mode.
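For sessions you start yourself in a terminal, the `claude` script on `PATH` can be a two-line shim. The following is a minimal sketch: `install_shim` and the `/opt/corp/bin` directory are hypothetical, and it assumes the paths contain no double quotes.

```bash
#!/bin/sh
# Hypothetical helper: write a script named "claude" into directory $1
# that runs launcher $2 with the real binary $3 and the user's arguments.
# Assumes the paths contain no double quotes.
install_shim() {
  mkdir -p "$1"
  printf '#!/bin/sh\nexec "%s" "%s" "$@"\n' "$2" "$3" > "$1/claude"
  chmod +x "$1/claude"
}
```

For example, run `install_shim /opt/corp/bin /opt/corp/launcher '$HOME/.local/bin/claude'` and put `/opt/corp/bin` ahead of `~/.local/bin` on `PATH`. The single quotes defer `$HOME` until the shim runs, so one shim serves every user, and the managed symlink stays untouched.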

### Helper process names in process monitors

With a launcher configured, `ps` and Activity Monitor no longer show Claude Code's `claude bg-pty-host` and `claude bg-spare` labels for the background helper processes, because the launcher's `exec` rebuilds the argument list. Losing the labels is a side effect, not concealment: the processes are otherwise unchanged, and Claude Code identifies its own processes by binary path, never by display name.
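The effect is easy to reproduce with any program. This sketch assumes the display label is carried in argument zero, which is an illustration rather than a statement of how Claude Code sets its labels; `demo-label` and `run_labeled` are hypothetical names, and `exec -a` requires Bash.

```bash
#!/bin/sh
# A pass-through launcher in a scratch directory.
dir=$(mktemp -d)
printf '#!/bin/sh\nexec "$@"\n' > "$dir/launcher"
chmod +x "$dir/launcher"

# Hypothetical helper: start a command with argument zero set to a label.
# Assumption: the label a process monitor shows lives in argument zero.
run_labeled() { bash -c 'exec -a demo-label "$@"' _ "$@"; }

direct=$(run_labeled bash -c 'echo "$0"')
wrapped=$(run_labeled "$dir/launcher" bash -c 'echo "$0"')

echo "$direct"   # demo-label
echo "$wrapped"  # bash
```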

## Set up the launcher

**1. Write the launcher script**

Create an executable script at an absolute path, such as `/opt/corp/launcher`. Claude Code runs it with the full Claude Code command as its arguments, and the script must end by calling `exec "$@"` so it replaces itself with Claude Code:

```bash
#!/bin/sh
# Your organization's setup: enter the sandbox, apply
# network controls, or inject credentials.
exec "$@"
```

Make it executable with `chmod +x`. The setup portion is whatever your launcher must do before Claude Code runs; [the launcher contract](#the-launcher-contract) below lists the rules the script has to follow.
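Before deploying the script, you can smoke-test it with `/bin/sh` standing in for Claude Code. This is a minimal sketch, not an official check: `check_launcher` and `PROBE_VAR` are hypothetical names, and the process ID test assumes the launcher doesn't enter a new PID namespace.

```bash
#!/bin/sh
# Hypothetical helper: test launcher $1 and print "ok" or the first failure.
check_launcher() {
  launcher=$1

  # exec keeps the process ID, so both printed IDs must match.
  # Assumes no new PID namespace. Stray output also fails this check.
  pids=$(/bin/sh -c 'echo $$; exec "$0" /bin/sh -c "echo \$\$"' "$launcher")
  set -- $pids
  if [ "$#" -ne 2 ] || [ "$1" != "$2" ]; then
    echo "fail: no exec, or extra output"; return 1
  fi

  # Arguments, including spaces and empty strings, must arrive unchanged.
  args=$("$launcher" /bin/sh -c 'printf "[%s]" "$@"' _ --flag 'a b' '')
  if [ "$args" != "[--flag][a b][]" ]; then
    echo "fail: arguments changed"; return 1
  fi

  # An inherited variable (hypothetical name) must survive.
  seen=$(PROBE_VAR=kept "$launcher" /bin/sh -c 'echo "$PROBE_VAR"')
  if [ "$seen" != "kept" ]; then
    echo "fail: environment dropped"; return 1
  fi

  echo ok
}
```

Run it as `check_launcher /opt/corp/launcher`.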

> [!NOTE]
>
> If you previously replaced the `~/.local/bin/claude` symlink with your launcher, restore the original symlink in the same change. A replaced symlink makes the first wrapped session start the background service through both launchers at once, and it puts the installation into an externally managed state: `/doctor` reports it, auto-update leaves the file in place, and cleanup of old versions stays disabled until the installer manages that path again.

**2. Set CLAUDE_CODE_PROCESS_WRAPPER in settings**

Set the variable in the `env` block of a settings file so the detached background service inherits it. A shell `export` isn't enough: the background service starts on demand, outlives your shell, and never re-reads shell profiles.

For one machine, add it to `~/.claude/settings.json`. To deploy it to every machine in your organization, put the same block in [managed settings](/docs/en/managed-settings):

```json
{
  "env": {
    "CLAUDE_CODE_PROCESS_WRAPPER": "/opt/corp/launcher"
  }
}
```

When more than one source sets the variable, the managed settings value overrides both `~/.claude/settings.json` and a value exported in the shell, so users can't point the processes Claude Code starts from its own binary at a different launcher.

The [`processWrapper` setting](/docs/en/settings-reference#processwrapper), which requires Claude Code v2.1.210 or later, carries the same value as a named, top-level settings key. Use it when your organization pushes settings as individual keys rather than as an `env` block. The following settings file sets the same launcher through the key:

```json
{
  "processWrapper": "/opt/corp/launcher"
}
```

`CLAUDE_CODE_PROCESS_WRAPPER` takes precedence when both are set.

Because `processWrapper` is a named setting, an organization that delivers it through [remote managed settings](/docs/en/managed-settings#delivery-mechanisms) sees it listed on the [security approval dialog](/docs/en/server-managed-settings#security-approval-dialogs) alongside the other settings that run administrator-supplied executables.

Project and local settings can't configure the launcher. A file committed to a repository must not be able to put a binary in front of every Claude Code process on the machine, so Claude Code ignores `CLAUDE_CODE_PROCESS_WRAPPER` in `.claude/settings.json` or `.claude/settings.local.json` with a warning in the [debug log](/docs/en/troubleshooting), and never reads the `processWrapper` key from those files.
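If a launcher seems to have no effect, it can help to rule out a value placed in one of those ignored files. This is a minimal sketch: `find_ignored_wrapper` is a hypothetical helper, and it uses a plain text match rather than parsing the JSON.

```bash
#!/bin/sh
# Hypothetical helper: list project or local settings files under
# repository $1 that mention the launcher, where it has no effect.
# This is a text match, so it doesn't check where the key appears.
find_ignored_wrapper() {
  for f in "$1/.claude/settings.json" "$1/.claude/settings.local.json"; do
    if [ -f "$f" ]; then
      grep -lE 'CLAUDE_CODE_PROCESS_WRAPPER|"processWrapper"' "$f" || true
    fi
  done
}
```

Run `find_ignored_wrapper .` from a repository root, and move any value it finds to `~/.claude/settings.json` or managed settings.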

**3. Restart the background service and your sessions**

A running background service and any open `claude` sessions read the variable once at startup, so they keep launching unwrapped processes until restarted. Run `claude daemon stop --any` to stop the on-demand service. The next command that needs it, such as `claude agents`, starts a wrapped one. Then restart your open `claude` sessions.

On machines where you can't run the restart yourself, the first session started after the settings push automatically retires a leftover unwrapped on-demand service. A machine where no new session starts keeps its unwrapped background service until one does.

**4. Verify**

Run `/status` in a session: the Self-exec entry shows the resolved launch command and warns when the running background service doesn't match it. `claude daemon status` prints the same information from the shell. It keeps doing so after you unset the variable, whereas `/status` then drops the entry.
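To script this check across a fleet, you can look for the launcher's path in the status output. This is a minimal sketch: `launcher_resolved` is a hypothetical helper.

```bash
#!/bin/sh
# Hypothetical helper: print the status report and succeed only when it
# mentions launcher path $1.
launcher_resolved() {
  report=$(claude daemon status 2>&1)
  printf '%s\n' "$report"
  case $report in
    *"$1"*) return 0 ;;
    *) return 1 ;;
  esac
}
```

A match from `launcher_resolved /opt/corp/launcher` shows only that the path appears in the report, so read the printed output for a mismatch warning as well.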

## The launcher contract

When the launcher can't run, Claude Code refuses to start the process instead of starting it unwrapped. The exception is Windows, where [the variable is ignored](#what-the-launcher-covers) and processes start unwrapped. The script must follow these rules:

* **End with `exec "$@"`.** A launcher that forks a child and exits leaves an orphaned Claude Code process the background service can't track. Agent view marks such a session failed with a message naming the launcher, and the service reaps what the launcher left behind.
* **Don't reorder, absorb, or add to Claude Code's arguments.** Remove the launcher's [own arguments](#pass-arguments-to-the-launcher), which come first, and pass the rest to `exec` as it arrived.
* **Pass every inherited environment variable through to `exec`.** Adding variables, such as injected credentials, is fine; dropping inherited ones is not.
  * The per-session authentication tokens, the model and provider selection, and `CLAUDE_CODE_PROCESS_WRAPPER` itself all travel on the inherited environment, so a launcher that rebuilds it from an allow list breaks the sessions it starts, and `/status` reports a launcher mismatch.
  * If the launcher must enter a namespace or sandbox that resets the environment, re-export the inherited environment inside it verbatim.
* **Reach `exec` within about three seconds each time the launcher runs.** A background session can run the launcher three times in series before its first output. Do slow work such as a single sign-on exchange lazily or from a cache, and give any step that waits on the network its own time limit.
* **Tolerate being invoked from inside itself.** Claude Code applies the launcher again each time a wrapped process starts another Claude Code process, so a launcher that acquires an exclusive resource must detect that it already holds it.
* **Don't write to the terminal or standard output before Claude Code starts.** Anything printed before the `exec` is reported as the crash cause if the session dies before initializing. Text on standard output also reaches a program that reads Claude Code's output, such as a script that parses `claude -p` results.
* **Don't depend on how arguments are spelled.** A flag's value can arrive as its own argument, `--flag value`, or joined to the flag, `--flag=value`. Which form a flag uses can change between versions.
* **Run `exec` from the directory the launcher started in.** Claude Code works in the directory it starts in, so a launcher that changes directory can start a session in the wrong project. If the launcher must enter a namespace or sandbox that resets the working directory, change back to the starting directory inside it, before the `exec`.
* **Don't read standard input.** A command that reads it before the `exec`, such as one that asks for a password, can wait for input that doesn't come and leave the session stuck. It can also take input meant for Claude Code, and the session can then run without that input and report no error. Redirect such a command's input from `/dev/null`.
* **Call other programs by absolute path.** The launcher can start with a `PATH` that lacks the directories your shell profile adds.
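The rules above can be combined into one credential-injecting launcher. This is a sketch under stated assumptions: the `fetch-token` helper, the cache and log paths, and the `CORP_*` variables are hypothetical, `/usr/bin/timeout` is assumed to be GNU coreutils (macOS doesn't ship it by default), and cache expiry is left out.

```bash
#!/bin/sh
# Write the sketch to a scratch directory so it can be tried safely.
dir=$(mktemp -d)
cat > "$dir/launcher" <<'EOF'
#!/bin/sh
start_dir=$PWD
cache="$HOME/.cache/corp-token"       # hypothetical cache file, no expiry
log="$HOME/.cache/corp-launcher.log"  # hypothetical log file

# Slow path: fetch only on a cache miss, with a time limit, no standard
# input, no terminal output, and absolute paths.
# fetch-token is hypothetical; GNU timeout is assumed.
if [ ! -s "$cache" ]; then
  /bin/mkdir -p "$HOME/.cache"
  (
    umask 077
    /usr/bin/timeout 2 /opt/corp/bin/fetch-token \
      </dev/null >"$cache.$$" 2>>"$log" && /bin/mv "$cache.$$" "$cache"
    /bin/rm -f "$cache.$$"
  )
fi

# Fail closed: refuse to start without a credential.
if [ ! -s "$cache" ]; then
  echo "launcher: no credential available" >&2
  exit 1
fi

# Add a variable; every inherited variable stays in place.
CORP_TOKEN=$(/bin/cat "$cache")
export CORP_TOKEN

# Nested runs inherit the marker and skip the exclusive setup.
if [ -z "${CORP_LAUNCHER_ACTIVE:-}" ]; then
  export CORP_LAUNCHER_ACTIVE=1
  # Exclusive setup goes here and may change directory.
fi

cd "$start_dir" || exit 1
exec "$@"
EOF
chmod +x "$dir/launcher"
```

The script prints only on the failure path, where the message is useful as the reported crash cause. It rereads the cache on every run, so nested sessions pick up a refreshed credential instead of inheriting the one the background service started with.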

### Format of the launcher value

`CLAUDE_CODE_PROCESS_WRAPPER` and the `processWrapper` setting take the same format. For most launchers, the value is the script's absolute path, like `/opt/corp/launcher`.

To pass your launcher arguments of its own, write them after the path. Claude Code parses the value as an argument list, not a shell command:

* Whitespace separates tokens, and double quotes group a token that contains spaces. A single quote is an ordinary character, so `'a b'` is two tokens.
* A value that starts with `[` is read as a JSON string array, such as `["/opt/corp/launcher", "--profile", "cc"]`.
* Shell syntax doesn't work: there is no variable expansion or globbing, and an unquoted operator such as `;`, `|`, `&`, or `$(` is rejected as a configuration error rather than reinterpreted.

When the value can't be used, Claude Code refuses to start the affected process and [reports the reason](/docs/en/errors#claude_code_process_wrapper-launcher-errors).
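The whitespace, quoting, and operator rules can be modeled in a few lines to preview how a value splits. This is an approximation written from the rules above, not Claude Code's parser: `split_value` and the `--label` flag are hypothetical, and the sketch skips the JSON array form, escapes, unterminated quotes, and any operators beyond the four listed.

```bash
#!/bin/sh
# Hypothetical approximation: print each token of value $1 in brackets,
# or reject an unquoted ; | & or $( operator.
split_value() {
  printf '%s\n' "$1" | awk '{
    out = ""; tok = ""; have = 0; quoted = 0
    for (i = 1; i <= length($0); i++) {
      c = substr($0, i, 1)
      if (c == "\"") { quoted = !quoted; have = 1 }
      else if (!quoted && (c == " " || c == "\t")) {
        if (have) out = out "[" tok "]"
        tok = ""; have = 0
      }
      else if (!quoted && (c ~ /[;|&]/ || substr($0, i, 2) == "$(")) {
        print "rejected"; exit 1
      }
      else { tok = tok c; have = 1 }
    }
    if (have) out = out "[" tok "]"
    print out
  }'
}

# --label is a hypothetical launcher flag.
split_value '/opt/corp/launcher --label "a b"'  # [/opt/corp/launcher][--label][a b]
split_value "/opt/corp/launcher 'a b'"          # [/opt/corp/launcher]['a][b']
split_value '/opt/corp/launcher; id' || true    # rejected
```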

In a settings file, the value is itself a JSON string, so write the array form inside that string and escape its quotes: `"[\"/opt/corp/launcher\", \"--profile\", \"cc\"]"`.
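As a minimal sketch, assuming the file holds no other settings, the escaped array sits in the `env` block like this:

```json
{
  "env": {
    "CLAUDE_CODE_PROCESS_WRAPPER": "[\"/opt/corp/launcher\", \"--profile\", \"cc\"]"
  }
}
```

These tokens contain no spaces, so the plain string `"/opt/corp/launcher --profile cc"` describes the same argument list.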

### Pass arguments to the launcher

Write the launcher's own arguments after its path in [the value](#format-of-the-launcher-value), and remove them in the script before the `exec` call. They reach the script first, ahead of the Claude Code command. The following script, written for the value `/opt/corp/launcher --profile cc`, saves the profile name and then removes both arguments with `shift`:

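```bash
#!/bin/sh
# The launcher's own arguments arrive first: save the profile name,
# then remove both so "$@" holds only the Claude Code command.
if [ "$1" = "--profile" ]; then
  profile="$2"
  shift 2
fi
# Your organization's setup for "$profile".
exec "$@"
```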

Use the [Verify step](#set-up-the-launcher) to see the launch command Claude Code resolved from the value.
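A launcher with several options can loop until it reaches the first token it doesn't recognize, which is the start of the Claude Code command. This is a minimal sketch: the `--region` option and the `CORP_*` variables are hypothetical, and `/bin/sh` stands in for Claude Code.

```bash
#!/bin/sh
dir=$(mktemp -d)
cat > "$dir/launcher" <<'EOF'
#!/bin/sh
# Consume the launcher's own options (--region is hypothetical) and stop
# at the first other token, leaving the remaining arguments untouched.
while [ "$#" -gt 0 ]; do
  case $1 in
    --profile) profile=$2; shift 2 ;;
    --region)  region=$2;  shift 2 ;;
    *) break ;;
  esac
done
export CORP_PROFILE="$profile" CORP_REGION="$region"  # hypothetical names
exec "$@"
EOF
chmod +x "$dir/launcher"

# A later --profile belongs to the wrapped command and passes through.
result=$("$dir/launcher" --profile cc --region eu \
  /bin/sh -c 'echo "$CORP_PROFILE $CORP_REGION $1 $2"' _ --profile x)
echo "$result"  # cc eu --profile x
```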

## Relationship to `CLAUDE_CODE_SHELL_PREFIX`

`CLAUDE_CODE_PROCESS_WRAPPER` wraps Claude Code's own processes and passes the command as separate argv tokens for the launcher to `exec`. [`CLAUDE_CODE_SHELL_PREFIX`](/docs/en/env-vars) wraps the shell commands Claude runs on your behalf, such as Bash tool calls, hooks, and the commands that start stdio MCP servers. It passes each command as a single shell-quoted string in `$1` for the wrapper to re-evaluate. A launcher written for one doesn't work as the other.
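The two calling conventions can be compared side by side. This is a minimal sketch: both script names are hypothetical, `/bin/echo` stands in for the wrapped command, and re-evaluating with `/bin/sh -c` is an assumption, since a real prefix may need the shell the command was written for.

```bash
#!/bin/sh
dir=$(mktemp -d)

# Process-wrapper style: the command arrives as separate arguments.
printf '#!/bin/sh\nexec "$@"\n' > "$dir/process-wrapper"
# Shell-prefix style: the command arrives as one string in $1.
# Assumption: /bin/sh is a suitable shell for re-evaluating it.
printf '#!/bin/sh\nexec /bin/sh -c "$1"\n' > "$dir/shell-prefix"
chmod +x "$dir/process-wrapper" "$dir/shell-prefix"

"$dir/process-wrapper" /bin/echo 'a b'  # a b
"$dir/shell-prefix" "/bin/echo 'a b'"   # a b

# Swapped: the prefix script drops every argument after $1 and prints
# an empty line, and the process wrapper treats the string as a file name.
"$dir/shell-prefix" /bin/echo 'a b'
"$dir/process-wrapper" "/bin/echo 'a b'" 2>/dev/null || echo "exec failed"
```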

## Related resources

* [Agent view](/docs/en/agent-view): the background sessions and supervisor process the launcher covers
* [Environment variables](/docs/en/env-vars): the `CLAUDE_CODE_PROCESS_WRAPPER` reference entry
* [Managed settings](/docs/en/permissions#managed-settings): deliver the `env` block across a fleet
* [Launcher error reference](/docs/en/errors#claude_code_process_wrapper-launcher-errors): the refusal messages and how to recover