# Manage costs effectively
Source: https://code.claude.com/docs/en/costs

Track token usage, set team spend limits, and reduce Claude Code costs with context management, model selection, extended thinking settings, and preprocessing hooks.

Claude Code charges by API token consumption. For subscription plan pricing (Pro, Max, Ultra, Team, Enterprise), see [claude.com/pricing](https://claude.com/pricing). Per-developer costs vary widely based on model selection, codebase size, and usage patterns such as running multiple instances or automation.

Across enterprise deployments, the average cost is around \$13 per developer per active day and \$150-250 per developer per month, with costs remaining below \$30 per active day for 90% of users. To estimate spend for your own team, start with a small pilot group and use the tracking tools below to establish a baseline before wider rollout.
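
As a rough sketch, you can turn pilot numbers into a rollout estimate by averaging cost per active day and scaling it up. The function name, the pilot figures, the 15 active days, and the 40-developer team below are hypothetical.

```python
from statistics import mean


def project_monthly_spend(
    pilot_daily_costs: list[float], active_days_per_month: int, developers: int
) -> tuple[float, float]:
    """Return (per-developer, whole-team) monthly spend in USD."""
    # Average cost of one developer's active day during the pilot.
    per_active_day = mean(pilot_daily_costs)
    per_developer = per_active_day * active_days_per_month
    return per_developer, per_developer * developers


# Hypothetical pilot data: USD per developer per active day.
pilot = [8.0, 11.0, 13.0, 15.0, 18.0]
per_dev, team = project_monthly_spend(pilot, active_days_per_month=15, developers=40)
print(f"${per_dev:,.0f} per developer, ${team:,.0f} for the team")
# $195 per developer, $7,800 for the team
```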

This page covers Claude Code usage only: how to [track your costs](#track-your-costs), [manage costs for your organization](#manage-costs-for-your-organization), and [reduce token usage](#reduce-token-usage). For usage limits in other Claude products, see the [Claude Help Center](https://support.claude.com).

## Track your costs

### Using the `/usage` command

> [!NOTE]
>
> The Session block in `/usage` shows API token usage and is intended for API users. On Pro, Max, and Ultra, the `Estimated cost` figure isn't your bill. For how usage credits are billed, see [Manage usage credits for paid Claude plans](https://support.claude.com/en/articles/12429409-manage-usage-credits-for-paid-claude-plans). Subscribers see plan usage bars, activity stats, and a usage breakdown on the same screen.

Run `/usage` at the Claude Code prompt and look under the **Session** heading for your current session's token usage.

Claude Code computes the dollar figure locally from token counts at list price, unless a [`modelPricing`](/docs/en/settings-reference#modelpricing) table is in effect. An administrator sets one in your organization's managed settings so the figure uses your contracted rates, and while a table is in effect the `Estimated cost` line carries the note `at your organization's configured rates`. The figure is an estimate, so for authoritative billing see [Manage costs for your organization](#manage-costs-for-your-organization).

```text theme={null}
Estimated cost:        $0.55
Total duration (API):  6m 20s
Total duration (wall): 6h 33m 10s
Total code changes:    0 lines added, 0 lines removed
Usage by model:
   claude-sonnet-4-6:  1.2k input, 5.3k output, 940.0k cache read, 50.0k cache write ($0.55)
```

These totals reset when `/clear` starts a new session, so the next session's total cost starts at \$0. Before v2.1.211, they kept accumulating across `/clear` for the lifetime of the Claude Code process.

For a response from the Claude API billed at the 1.1× [data residency rate](https://platform.claude.com/docs/en/about-claude/pricing#data-residency-pricing), Claude Code multiplies the list price of that response's tokens by 1.1 in the session cost figure. The same total appears in the [status line's cost field](/docs/en/statusline#cost-and-duration-tracking), and the multiplied figure also counts toward [`--max-budget-usd`](/docs/en/cli-reference#cli-flags).
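
The estimate can be sketched as a sum of token counts times per-million-token rates. The rates below are assumed list prices chosen for illustration, so check the pricing page for current values. The function name is hypothetical, and the sketch treats the sample session above as a single response.

```python
# Assumed list prices, in USD per million tokens (not authoritative).
RATES = {"input": 3.00, "output": 15.00, "cache_read": 0.30, "cache_write": 3.75}
DATA_RESIDENCY_MULTIPLIER = 1.1


def estimated_cost(tokens: dict[str, int], data_residency: bool = False) -> float:
    """Price one response's tokens, optionally at the data residency rate."""
    base = sum(count * RATES[kind] for kind, count in tokens.items()) / 1_000_000
    return base * DATA_RESIDENCY_MULTIPLIER if data_residency else base


# Token counts from the sample Session block.
session = {"input": 1_200, "output": 5_300, "cache_read": 940_000, "cache_write": 50_000}
print(f"${estimated_cost(session):.2f}")                       # $0.55
print(f"${estimated_cost(session, data_residency=True):.2f}")  # $0.61
```

Under these assumed rates, cache reads make up about half of the \$0.55 even though they are the cheapest token type, because there are so many of them.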

#### Prompt cache statistics

After the main conversation's first API response, Claude Code also adds a `Prompt cache (main)` line to the Session block, summarizing the session's [prompt cache](/docs/en/prompt-caching) use: the request count, the share of input tokens served from cache, cache misses, and whether the cache is warm right now. Requires Claude Code v2.1.251 or later.

```text theme={null}
Prompt cache (main):   14 requests · 91% of input tokens from cache · 2 misses (last 6m 10s ago, 310.2k tokens re-cached) · 1 expected rebuild (compaction or tool-result clearing) · warm (1h TTL, last activity 40s ago)
```

The misses, expected rebuilds, and warm or cold parts of the line mean the following:

* **Misses**: requests that re-processed content the cache already held, with the time of the last miss and how many tokens those requests wrote back to the cache. [Actions that invalidate the cache](/docs/en/prompt-caching#actions-that-invalidate-the-cache) lists the usual causes. When Claude Code can identify a likely cause for the last miss, the line names it too, for example `likely cause: tool definitions changed`. The likely-cause text requires Claude Code v2.1.260 or later.
* **Expected rebuilds**: when Claude Code has itself just rewritten the conversation, by [compaction](/docs/en/prompt-caching#compacting-the-conversation) or by clearing old tool results from context, it counts the same kind of miss as an expected rebuild instead. This part appears only after at least one expected rebuild has happened.
* **Warm or cold**: whether the cached prefix is still within its [cache lifetime](/docs/en/prompt-caching#cache-lifetime), with the TTL in effect. When the cache is cold, the line shows how long the session has been idle. When no response has reported cache tokens, the line ends with `no prompt caching reported by the API` instead.

The counts come from the cache token fields in the API's responses, so the line works on every provider and gateway. It covers the main conversation only, not subagents. `/clear` resets it with the rest of the Session block.

Status line scripts can read the same numbers from the [`prompt_cache` object](/docs/en/statusline#prompt-cache-fields).

#### Plan usage breakdown

On a Pro, Max, Ultra, Team, or Enterprise plan, `/usage` also shows a breakdown of what counts against your plan limits, with recommendations:

* **Attribution**: recent usage attributed to skills, subagents, plugins, and individual MCP servers, each shown as a percentage of the total. An MCP server's share counts only the requests that consumed one of its tool results. Before v2.1.222, after one call to an MCP server, Claude Code attributed every subsequent request to that server, overstating its share.
* **Recommendations**: suggested changes, one per row. Each row starts with a share of your recent usage, at least 10%, as in `25%  Trim ~/code/api/CLAUDE.md · 49k tokens per request`.
  * **How to read the share**: it tells you how much of your usage the row applies to, not how much the change saves. One request can count toward several rows, so the shares can add up to more than 100%.
  * **How to apply recommendations**: Claude Code can apply some of them for you. See [Apply recommendations with the fix shortcut](#apply-recommendations-with-the-fix-shortcut).
* **Loops**: a row for each of the heaviest [`/loop` or other session-scoped scheduled tasks](/docs/en/scheduled-tasks) that ran recently in terminal sessions, ordered by total tokens, with a count of the rest. Requires Claude Code v2.1.242 or later.
  * **What each row reports**: how often the task fires, how many times it ran, its total and per-run tokens, and when it last ran
  * **Stopped and re-created loops**: Claude Code keys a row by the task's prompt, so a loop you stop and re-create stays one row

Press `d` or `w` to switch between the last 24 hours and the last 7 days. The figures are approximate and computed from local session history on this machine, so usage from other devices or claude.ai is not included.

In the [VS Code extension](/docs/en/vs-code#check-account-and-usage), the attribution shares and recommendations appear in the Account & usage dialog with a Day and Week toggle, without the Loops rows.
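
The sketch below shows why recommendation shares can add up to more than 100%. The row labels and usage amounts are hypothetical.

```python
from collections import Counter

# Hypothetical requests: (usage amount, recommendation rows the request counts toward).
requests = [
    (500, {"effort", "claude_md"}),
    (300, {"effort", "compact"}),
    (150, {"claude_md"}),
    (50, {"rare"}),
]


def shares(reqs: list[tuple[int, set[str]]]) -> dict[str, int]:
    """Percentage of usage each row applies to, keeping rows at 10% or more."""
    total = sum(usage for usage, _ in reqs)
    per_row: Counter[str] = Counter()
    for usage, rows in reqs:
        for row in rows:
            # One request can count toward several rows.
            per_row[row] += usage
    return {row: round(100 * t / total) for row, t in per_row.items() if 10 * t >= total}


result = shares(requests)
print(sorted(result.items()))  # [('claude_md', 65), ('compact', 30), ('effort', 80)]
print(sum(result.values()))    # 175
```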

#### Apply recommendations with the fix shortcut

When the `/usage` footer shows a hint such as `f to fix 2 of 3`, press `f` to have Claude Code act on the recommendations it can. The `f` shortcut requires Claude Code v2.1.305 or later.

1. After any turn in progress ends, Claude Code runs the [`/effort`](/docs/en/model-config#adjust-effort-level) command from each row that shows one without `run` before it.
2. Claude then gets one prompt with a step for each of the other rows it can act on. The prompt asks Claude to show you each change before making it.

To see what pressing `f` does with each of your rows, find the row's shape in the first column:

| Row shape | Example row | When you press `f` |
| :- | :- | :- |
| Ends in an `/effort` command with no `run` before it | `40%  Switch from max to high effort · /effort high` | Claude Code runs the command |
| Ends in `run` and a command | `30%  Compact before you step away · run /compact` | Nothing happens for this row. Run the command yourself at the Claude Code prompt |
| Ends in anything else | `25%  Trim ~/code/api/CLAUDE.md · 49k tokens per request` | Claude gets a step in the prompt for some of these rows, and nothing happens for the rest. If Claude shows you no change for a row, follow that recommendation yourself |

In `f to fix 2 of 3`, the first number counts the rows Claude Code acts on when you press `f`, and the second counts the rows shown. A hint with no `of` in it, such as `f to fix both`, means Claude Code acts on every row shown.
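
The table can be read as a small classifier on the text after a row's last `·`. This is a sketch of the documented rules, not Claude Code's parser, and the function name and labels are hypothetical.

```python
def f_action(row: str) -> str:
    """Classify a recommendation row by how it ends."""
    # Assumption: the deciding text follows the last middle dot.
    tail = row.rsplit("·", 1)[-1].strip()
    if tail.startswith("run /"):
        return "manual"  # nothing happens; run the command yourself
    if tail.startswith("/effort"):
        return "auto"  # Claude Code runs the command
    return "maybe"  # Claude may or may not get a step for this row


rows = [
    "40%  Switch from max to high effort · /effort high",
    "30%  Compact before you step away · run /compact",
    "25%  Trim ~/code/api/CLAUDE.md · 49k tokens per request",
]
actions = [f_action(row) for row in rows]
print(actions)  # ['auto', 'manual', 'maybe']
```

For these three rows, a hint of `f to fix 2 of 3` would suggest that the `maybe` row gets a step in the prompt.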

While [Remote Control](/docs/en/remote-control) is connected, the footer shows no `f` hint. If pressing `f` closes `/usage` with `Nothing was sent. Turn off Remote Control to use fixes.`, Remote Control connected while `/usage` was open. To restore the shortcut, [disconnect Remote Control](/docs/en/remote-control#check-connection-status), then run `/usage` at the Claude Code prompt and press `f` again.

#### Check your usage-credits spend

`/usage` also shows a usage-credits row while [usage credits](#add-usage-credits-to-your-subscription) are on. What the row shows depends on your plan:

* **Pro, Max, and Ultra**: your spend for the current month, measured against your monthly spend limit when you have set one. When you haven't set a limit, the row shows `Unlimited` and no spend figure.
* **Team and Enterprise**: your own spend for the current month, measured against any [limit your organization set](#claude-for-teams-and-enterprise) that applies to you. A limit that covers the whole organization doesn't appear in the row. When you have no limit of your own, the row shows your spend with no limit beside it. While usage credits are off for you, `/usage` shows no usage-credits row.

When you have a spend limit, the row appears as soon as usage credits are on and shows 0% until you first spend usage credits. Before v2.1.236, `/usage` showed the row only on Pro, Max, and Ultra plans, and a row with a spend limit stayed hidden until you had spent something.

#### When the usage request fails

When the request for your plan limits fails, most often because the usage endpoint is rate limited, `/usage` shows a note about the failure and any usage bars it already has. If you see the `Showing last-known usage` note, the bars were saved on this machine within the past 60 minutes. Press `r` to retry.

A message such as `rate limited until 3:14am` in `/usage` means Claude Code can't fetch your plan limits again until then, not that your work with Claude is limited. If you press `r` earlier, expect the same message. Press `r` after that time for fresh data.

### Read the token count beside the spinner

While Claude works in the main conversation, the line beside the spinner can end with an elapsed time and a token count, as in `Deciphering… (10m 27s · ↓ 5.5k tokens)`. It is a live, approximate count of the output the current turn has produced so far. The arrow beside the count points down while output arrives or tools run.

* **What it covers**: output the turn generates, such as the text and tool calls Claude streams back, its thinking, and the output of subagents that run in the [foreground](/docs/en/sub-agents#run-subagents-in-foreground-or-background)
* **What it leaves out**: what Claude Code sends to the model, so your prompt, the conversation history, and the rest of your context don't move it
* **When it resets**: at the start of each turn, and when Claude Code [compacts the conversation](/docs/en/prompt-caching#compacting-the-conversation)
* **When it stays hidden**: until output starts arriving, when the row is too narrow to fit it, and in [screen reader mode](/docs/en/accessibility)

It won't match the `Usage by model` output figures in the `/usage` Session block, which add up the whole session rather than one turn. It also differs from the token count [verbose mode adds](/docs/en/statusline#notifications-share-the-status-line-row), because that count measures the size of your context rather than one turn's output.

### Analyze your usage patterns

Run [`/insights`](/docs/en/commands#all-commands) for a report on how you work rather than how many tokens you've used. It analyzes your recent sessions on this machine and writes an HTML report covering what you work on, friction points such as misunderstood requests or buggy code, and suggestions for using Claude Code more effectively. A single run analyzes up to 200 sessions it hasn't seen before and skips very short ones. When sessions are left out, the report header shows the analyzed count with the total in parentheses, for example `200 sessions (412 total)`.

When [auto mode](/docs/en/permission-modes#eliminate-prompts-with-auto-mode) is available to the session and your recent sessions mostly ran without it, the report can also include an estimate of how many permission prompts auto mode could have handled across those sessions.

Claude Code writes the latest report to `~/.claude/usage-data/report.html` and saves a timestamped copy of each run in the same directory, so earlier reports aren't overwritten. Claude Code deletes reports on the same schedule as the rest of your session data: at startup, it removes files older than [`cleanupPeriodDays`](/docs/en/claude-directory#cleaned-up-automatically), 30 days by default.

You can run `/insights` on any plan and with any provider. The analysis runs through the same provider and account as your regular sessions, and the tokens count against your plan or API usage. Sessions from other devices and claude.ai aren't included.

### Add usage credits to your subscription

[Usage credits](https://support.claude.com/en/articles/12429409-extra-usage-for-paid-claude-plans) let you keep working past your plan's usage limit. To manage them, run `/usage-credits` after signing in with your claude.ai subscription through `/login`. The command isn't available with API key authentication, and it can be missing if your organization can't turn on usage credits.

In self-serve Enterprise organizations, Enterprise trials, and Enterprise organizations billed through AWS Marketplace, the command requires Claude Code v2.1.248 or later; earlier versions reject it with [`Unknown command: /usage-credits`](/docs/en/errors#unknown-command).

This table shows what the command does for each role:

| Your role | What `/usage-credits` does |
| :- | :- |
| Pro, Max, or Ultra subscriber | Opens [**Settings > Usage**](https://claude.ai/settings/usage) on claude.ai in the browser. In its **Usage credits** section you can turn usage credits on or off and check your credit balance, this month's spend, and your monthly spend limit |
| Team or Enterprise member with billing access | Opens your organization's usage settings, [**Organization settings > Usage**](https://claude.ai/admin-settings/usage), in the browser |
| Team or Enterprise member without billing access | When you type it in a [foreground](/docs/en/agent-view) terminal session, Claude Code can ask you to confirm, then send a request to your organization's admins. Before v2.1.211, Claude Code sent the request without a confirmation step |

If you run `/usage-credits` again while your earlier request is waiting on an admin, Claude Code tells you a request has already been sent rather than sending a duplicate. After an admin dismisses your request, running the command again sends a new one. Before v2.1.222, a dismissed request also blocked new requests.

On Pro, Max, and Ultra plans, when you reach your spend limit with usage credits left, run `/rate-limit-options` in the terminal to raise or remove the limit. If the server rejects the change, see [Could not update your spend limit](/docs/en/errors#could-not-update-your-spend-limit).

## Manage costs for your organization

Which controls you have depends on how your organization accesses Claude Code: a Claude for Teams or Enterprise plan, the Claude Console, or a cloud provider. On the Console and on cloud providers, usage is billed per token to your organization. If your organization mixes sign-in methods, each developer is metered according to the one they authenticated with.

The table maps each setup to where you see spend, where you cap it, and how you pull per-user numbers. On an individual Pro, Max, or Ultra plan you have no organization to manage, so track your own usage-credit spend, including [fast mode](/docs/en/fast-mode#see-where-fast-mode-spend-appears), under [Add usage credits to your subscription](#add-usage-credits-to-your-subscription).

| Your setup | See spend | Cap spend | Per-user reporting |
| :- | :- | :- | :- |
| [Claude for Teams or Enterprise](#claude-for-teams-and-enterprise) | [Spend report in org analytics](https://support.claude.com/en/articles/12883420-view-usage-analytics-for-team-and-enterprise-plans) | Spend limits in admin settings | [Spend report CSV](https://support.claude.com/en/articles/12883420-view-usage-analytics-for-team-and-enterprise-plans); [Enterprise Analytics API](https://platform.claude.com/docs/en/api/admin/analytics) on Enterprise |
| [Claude Console (API)](#claude-console) | [Console Cost page](https://platform.claude.com/cost) | Organization and workspace spend limits | [Console dashboard](https://platform.claude.com/claude-code), [Claude Code Analytics API](https://platform.claude.com/docs/en/build-with-claude/claude-code-analytics-api) |
| [Amazon Bedrock, Google Cloud's Agent Platform, or Microsoft Foundry](#cloud-providers) | Your cloud billing console | Your cloud's budget controls | [OpenTelemetry](/docs/en/monitoring-usage) or an [LLM gateway](/docs/en/llm-gateway) |

[OpenTelemetry export](/docs/en/monitoring-usage) works on every setup and is the only option that streams per-user token and cost metrics into your own observability stack in near real time.

### Report spend at your contracted rates

By default, Claude Code computes every cost figure it shows developers at list price, so if your organization pays contracted rates, the figures in `/usage`, the status line, and OpenTelemetry don't match your bill. To make them match, set the [`modelPricing`](/docs/en/settings-reference#modelpricing) managed setting to your rates. The setting changes what Claude Code reports, not what Anthropic charges. Requires Claude Code v2.1.242 or later.

**1. Write the setting**

Enter the terms from your contract in one or both of these fields. The [`modelPricing` entry](/docs/en/settings-reference#modelpricing) has an example.

* **`overrides`**: each model's per-million-token rates
* **`multiplier`**: below 1 for a flat discount or above 1 for a markup. A markup requires Claude Code v2.1.271 or later.

**2. Deploy it through managed settings**

Deliver it as [managed settings](/docs/en/managed-settings): server-managed settings, an MDM policy, `managed-settings.json`, or a [policy helper](/docs/en/managed-settings#compute-the-policy-with-a-helper-program).

**3. Confirm the setting loaded**

Run `/usage` in a session that has [received the managed settings](/docs/en/managed-settings#read-the-source-in-%2Fstatus). The Session block's `Estimated cost` line shows `at your organization's configured rates`.

Update the setting when your contract changes.

The figures are estimates. The per-million-token prices in the `/model` picker stay at list price.
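
To see how the two fields differ, the sketch below prices the same usage at list price, with a `multiplier`, and with per-model rates standing in for `overrides`. All rates and token counts are hypothetical, the dictionaries are not the setting's schema, and the sketch doesn't model setting both fields at once.

```python
# Hypothetical rates, in USD per million tokens.
LIST_RATES = {"input": 3.00, "output": 15.00}
CONTRACT_RATES = {"input": 2.50, "output": 13.00}


def reported_cost(
    tokens: dict[str, int], rates: dict[str, float], multiplier: float = 1.0
) -> float:
    """Price token counts at the given rates, then scale the total."""
    base = sum(count * rates[kind] for kind, count in tokens.items()) / 1_000_000
    return base * multiplier


# Hypothetical monthly usage for one model.
month = {"input": 40_000_000, "output": 10_000_000}
print(f"list:      ${reported_cost(month, LIST_RATES):.2f}")        # list:      $270.00
print(f"discount:  ${reported_cost(month, LIST_RATES, 0.85):.2f}")  # discount:  $229.50
print(f"markup:    ${reported_cost(month, LIST_RATES, 1.10):.2f}")  # markup:    $297.00
print(f"overrides: ${reported_cost(month, CONTRACT_RATES):.2f}")    # overrides: $230.00
```

A flat multiplier fits a contract that discounts every token type equally. When input and output are discounted by different amounts, per-model rates keep the figure accurate as your mix of tokens changes.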

### Claude for Teams and Enterprise

On Claude for Teams and Enterprise plans, you use claude.ai to manage Claude Code spend. For usage limits and billing on each plan, see [Use Claude Code with your Team or Enterprise plan](https://support.claude.com/en/articles/11845131-use-claude-code-with-your-team-or-enterprise-plan).

* **See spend**: the [spend report in org analytics](https://support.claude.com/en/articles/12883420-view-usage-analytics-for-team-and-enterprise-plans) shows estimated spend per user and per model, updated daily, with CSV export. On Team plans and on seat-based Enterprise plans, which have Standard and Premium seats, the report covers usage-credit spend and appears once an Owner turns on [usage credits](https://support.claude.com/en/articles/12005970-manage-usage-credits-for-team-and-seat-based-enterprise-plans). For spend by cost code on eligible Enterprise plans, see [Track spend by cost code with project tags](https://support.claude.com/en/articles/18251257-track-spend-by-cost-code-with-project-tags).
* **See adoption**: the [analytics dashboard](https://claude.ai/analytics/claude-code) shows daily active users, sessions, and contribution metrics, with CSV export of contribution data. See [track team usage with analytics](/docs/en/analytics).
* **Cap spend**: set spend limits at [**Organization settings > Usage**](https://claude.ai/admin-settings/usage). For how spend limits work, see the Help Center article for [Team and seat-based Enterprise plans](https://support.claude.com/en/articles/12005970-manage-usage-credits-for-team-and-seat-based-enterprise-plans) or for [usage-based Enterprise plans](https://support.claude.com/en/articles/11526368-how-am-i-billed-for-my-enterprise-plan).
* **Pull per-user numbers**: on the Enterprise plan, the [Enterprise Analytics API](https://platform.claude.com/docs/en/api/admin/analytics) returns per-user usage and cost reports across Claude surfaces, including Claude Code. A Primary Owner [turns it on and creates a key](/docs/en/analytics#access-data-programmatically). On the Team plan, export the [spend report CSV](https://support.claude.com/en/articles/12883420-view-usage-analytics-for-team-and-enterprise-plans), which lists token usage and estimated spend per user and per model.

For how consumption differs across Claude chat, Claude Code, and Cowork, see the [Claude Enterprise consumption guide](https://support.claude.com/en/articles/14782391-claude-enterprise-consumption-guide).
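
Because the spend report CSV breaks spend down by user and by model, you may want to roll it up to one total per user. This sketch sums the export's `total_net_spend_usd` column. The rows are sample data, and `<email column>` and `<model column>` are placeholders, so match them to the header of your own export.

```python
import csv
import io
from collections import defaultdict
from decimal import Decimal

# Sample rows; the real export has more columns.
EXPORT = """<email column>,<model column>,total_net_spend_usd
ana@example.com,opus,41.20
ana@example.com,sonnet,6.30
raj@example.com,sonnet,12.75
"""


def spend_per_user(csv_text: str) -> list[tuple[str, Decimal]]:
    """Sum net spend across models, highest spender first."""
    totals: defaultdict[str, Decimal] = defaultdict(Decimal)
    for row in csv.DictReader(io.StringIO(csv_text)):
        # Decimal avoids float rounding drift when adding currency amounts.
        totals[row["<email column>"]] += Decimal(row["total_net_spend_usd"])
    return sorted(totals.items(), key=lambda item: item[1], reverse=True)


for user, total in spend_per_user(EXPORT):
    print(user, total)
# ana@example.com 47.50
# raj@example.com 12.75
```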

### Claude Console

API organizations manage Claude Code spend with the organization's [spend limit](https://platform.claude.com/docs/en/api/rate-limits#setting-your-own-spend-limit) and with [workspaces](https://platform.claude.com/docs/en/build-with-claude/workspaces). You can [set workspace spend limits](https://platform.claude.com/docs/en/build-with-claude/workspaces#workspace-limits) and [view cost and usage reporting](https://platform.claude.com/docs/en/build-with-claude/workspaces#usage-and-cost-tracking) in the Console.

> [!NOTE]
>
> The first time a member signs in and Claude Code [creates an API key](/docs/en/authentication#sign-in-without-an-api-key) for them, a workspace called "Claude Code" is automatically created in your Console organization. You can't create API keys for this workspace yourself; it is exclusively for Claude Code authentication and usage.
>
> For most organizations, Claude Code traffic in this workspace counts toward your organization's overall API rate limits. To cap the workspace's share, you can set a [rate limit for this workspace](https://platform.claude.com/docs/en/api/rate-limits#setting-lower-limits-for-workspaces) on the Console's [Rate limits page](https://platform.claude.com/usage/limits).

On the Console's [Cost](https://platform.claude.com/spending/cost) and [Usage](https://platform.claude.com/spending/api-usage) pages, the **No API key** entry includes Claude Code usage from developers who [signed in without an API key](/docs/en/authentication#sign-in-without-an-api-key).

To see each person's usage, set **Group by** to **User** on the Cost or Usage page. Usage that isn't tied to a person, such as a service account's, shows as **No user**. To group by user, you need a role that can see every member and workspace, such as [Admin](https://platform.claude.com/docs/en/manage-claude/admin-api#organization-roles-and-permissions).

For per-user reporting, the [Console dashboard](https://platform.claude.com/claude-code) shows spend and lines accepted per member, and the [Claude Code Analytics API](https://platform.claude.com/docs/en/build-with-claude/claude-code-analytics-api) returns daily per-user metrics programmatically with an [Admin API key](https://platform.claude.com/settings/admin-keys). See [analytics for API customers](/docs/en/analytics#access-analytics-for-api-customers).

#### Rate limit recommendations

When setting up Claude Code for teams, use these per-user recommendations for tokens per minute (TPM) and requests per minute (RPM), based on your organization's size:

| Team size | TPM per user | RPM per user |
| - | - | - |
| 1-5 users | 200k-300k | 5-7 |
| 5-20 users | 100k-150k | 2.5-3.5 |
| 20-50 users | 50k-75k | 1.25-1.75 |
| 50-100 users | 25k-35k | 0.62-0.87 |
| 100-500 users | 15k-20k | 0.37-0.47 |
| 500+ users | 10k-15k | 0.25-0.35 |

For example, if you have 200 users, you might request 20k TPM per user, or 4 million TPM in total (200 × 20,000 = 4,000,000).

The TPM per user decreases as team size grows because a smaller share of users tends to run Claude Code at the same time in larger organizations. These rate limits apply to the organization as a whole, not to each user, so one user can temporarily consume more than their calculated share while others are idle.

> [!NOTE]
>
> If you expect unusually high concurrent usage, such as live training sessions with large groups, you may need a higher TPM allocation per user.
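
A minimal sketch that turns the table into organization-wide ranges follows. The function name is hypothetical. The table's rows share their boundary values, so placing a boundary size such as 5 or 20 in the smaller row is an assumption.

```python
import math

# (largest team size in the row, TPM range per user, RPM range per user)
TIERS = [
    (5, (200_000, 300_000), (5, 7)),
    (20, (100_000, 150_000), (2.5, 3.5)),
    (50, (50_000, 75_000), (1.25, 1.75)),
    (100, (25_000, 35_000), (0.62, 0.87)),
    (500, (15_000, 20_000), (0.37, 0.47)),
    (math.inf, (10_000, 15_000), (0.25, 0.35)),
]


def org_limits(users: int) -> tuple[tuple[int, int], tuple[int, int]]:
    """Return ((low TPM, high TPM), (low RPM, high RPM)) for the whole organization."""
    if users < 1:
        raise ValueError("users must be at least 1")
    # Assumption: a boundary size such as 20 uses the smaller row.
    _, tpm, rpm = next(tier for tier in TIERS if users <= tier[0])
    return (tpm[0] * users, tpm[1] * users), (round(rpm[0] * users), round(rpm[1] * users))


print(org_limits(200))  # ((3000000, 4000000), (74, 94))
```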

### Cloud providers

On Amazon Bedrock, Google Cloud's Agent Platform, and Microsoft Foundry, Claude Code is billed per token to your cloud account, and spend controls live in your cloud provider's billing console. Claude Code does not send metrics from your cloud back to Anthropic, so the [analytics dashboards](/docs/en/analytics) and the Claude Code Analytics API do not cover this usage.

For per-user cost attribution, you have three options:

* **OpenTelemetry**: [export metrics](/docs/en/monitoring-usage) from each developer's machine to your own observability stack. This gives you per-user token counts, costs, and tool activity regardless of provider.
* **A Claude apps gateway**: a self-hosted [Claude apps gateway](/docs/en/claude-apps-gateway) provides per-user usage attribution, OTLP metrics with token counts, and [per-user spend limits](/docs/en/claude-apps-gateway-spend-limits) on these providers.
* **An LLM gateway**: route all Claude Code traffic through a proxy that tracks spend per key. Several large enterprises reported using [LiteLLM](/docs/en/llm-gateway), an open-source tool that [tracks spend by key](https://docs.litellm.ai/docs/proxy/virtual_keys#tracking-spend). This project is unaffiliated with Anthropic and has not been audited for security.
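
For the OpenTelemetry option, a small script can generate the `env` block you distribute in settings. The collector address and function name are hypothetical, and the choice of gRPC is an assumption. Confirm the variable names against the [monitoring page](/docs/en/monitoring-usage) before deploying.

```python
import json


def telemetry_settings(endpoint: str) -> str:
    """Build a settings fragment that exports metrics to an OTLP collector."""
    settings = {
        "env": {
            "CLAUDE_CODE_ENABLE_TELEMETRY": "1",
            "OTEL_METRICS_EXPORTER": "otlp",
            # Assumption: the collector accepts OTLP over gRPC.
            "OTEL_EXPORTER_OTLP_PROTOCOL": "grpc",
            "OTEL_EXPORTER_OTLP_ENDPOINT": endpoint,
        }
    }
    return json.dumps(settings, indent=2)


# Hypothetical collector address; 4317 is the default OTLP gRPC port.
print(telemetry_settings("http://collector.example.com:4317"))
```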

### When a developer asks about a limit

Developers usually bring limit questions to their admin, so it helps to know which ceiling they hit. These situations mean different things:

* **"You've hit your session limit" or "You've hit your weekly limit"**: a seat-based usage window on a subscription plan, shared across all models, so the developer can't restore access by switching models with `/model`. The message shows when the window resets. After the model-specific "You've hit your Opus limit" or "You've hit your Sonnet limit" message, switching to a model outside that family with `/model` does keep the developer working. See [usage limit errors](/docs/en/errors#youve-hit-your-session-limit). What the developer can do in the meantime:
  * Run [`/usage-credits`](#add-usage-credits-to-your-subscription) to manage or request usage credits.
  * On Claude Code v2.1.234 or later, [wait and continue the interrupted task automatically after the reset](/docs/en/interactive-mode#wait-for-a-usage-limit-to-reset); that section lists when Claude Code starts the wait on its own and when the developer picks it from `/rate-limit-options`. To control across your fleet whether the wait starts automatically, set [`autoContinueAtUsageLimit`](/docs/en/settings-reference#autocontinueatusagelimit) in [managed settings](/docs/en/settings#settings-precedence).
* **"You've hit your individual spend limit", "org's monthly spend limit", or "team's shared budget"**: the developer's request would be billed to usage credits, and those credits have reached a spend limit you set. To let the developer continue, go to [**Organization settings > Usage**](https://claude.ai/admin-settings/usage) and increase the limit the message names. When the message also names a plan reset time, the developer can instead wait until then. See [the error reference](/docs/en/errors#youve-hit-your-monthly-spend-limit) for each variant.
* **A spend limit message from a [Claude apps gateway](/docs/en/claude-apps-gateway)**: spending reached a cap you set on your self-hosted gateway, either the developer's own cap or a shared one. The gateway blocks the developer's requests until you raise the cap, or until the cap resets if it's above \$0. See [gateway spend limits](/docs/en/claude-apps-gateway-spend-limits) for caps, reset schedules, and the message the developer sees.
* **A context or auto-compact warning**: not a usage limit. The conversation has grown close to the session's [auto-compact window](/docs/en/model-config#set-the-auto-compact-window), the threshold where Claude Code summarizes older history to free space. Point the developer at [reduce token usage](#reduce-token-usage).
* **Unexpectedly high spend on an API or cloud-provider plan**: usually traces back to long sessions that were never cleared or to Opus left as the default model. The highest-impact habits to share are clearing between unrelated tasks and matching the model to the job, both covered in [reduce token usage](#reduce-token-usage).
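
If these questions reach you through a help desk, the quoted messages can be sorted by keyword. This is a sketch with hypothetical names and shortened advice. It covers only the messages quoted above, so gateway messages and context warnings fall through to a manual check.

```python
# (phrases to look for, suggested next step); phrases come from the quoted messages.
RULES = [
    (("opus limit", "sonnet limit"), "switch model family with /model"),
    (("session limit", "weekly limit"), "wait for the reset or run /usage-credits"),
    (
        ("individual spend limit", "monthly spend limit", "shared budget"),
        "raise the named limit in Organization settings > Usage",
    ),
]


def triage(message: str) -> str:
    """Return the first matching next step, or ask for a manual check."""
    text = message.lower()
    for phrases, action in RULES:
        if any(phrase in text for phrase in phrases):
            return action
    return "check manually"


print(triage("You've hit your Opus limit"))    # switch model family with /model
print(triage("You've hit your weekly limit"))  # wait for the reset or run /usage-credits
```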

### Agent team token costs

[Agent teams](/docs/en/agent-teams) spawn multiple Claude Code instances, each with its own context window. Token usage scales with the number of active teammates and how long each one runs.

To keep agent team costs manageable:

* Use Sonnet for teammates. It balances capability and cost for coordination tasks.
* Keep teams small. Every teammate you add carries its own context window and consumes its own tokens.
* Keep spawn prompts focused. Teammates load CLAUDE.md, MCP servers, and skills automatically, but everything in the spawn prompt adds to their context from the start.
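
A back-of-the-envelope model shows how team size and spawn prompt length multiply. All numbers and names are hypothetical, and the model counts only the starting context resent on each turn, so it understates real usage.

```python
def starting_context_tokens(
    teammates: int, turns: int, loaded_context: int, spawn_prompt: int
) -> int:
    """Input tokens spent resending each teammate's starting context."""
    # Assumption: every turn resends the loaded context plus the spawn prompt.
    return teammates * turns * (loaded_context + spawn_prompt)


# Hypothetical: 20k tokens of CLAUDE.md, MCP, and skill context over 30 turns.
baseline = starting_context_tokens(3, 30, 20_000, 1_000)
long_prompt = starting_context_tokens(3, 30, 20_000, 8_000)
large_team = starting_context_tokens(6, 30, 20_000, 1_000)
print(baseline, long_prompt, large_team)  # 1890000 2520000 3780000
```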

## Reduce token usage

Token costs scale with context size: the more context Claude processes, the more tokens you use. Claude Code lowers costs automatically in two ways: [prompt caching](/docs/en/prompt-caching) makes repeated content such as system prompts cheaper, and auto-compaction summarizes conversation history as the conversation approaches the [auto-compact window](/docs/en/model-config#set-the-auto-compact-window).
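
Each request carries the conversation so far, so the input processed over a session grows faster than the number of turns. The sketch below compares one long session with clearing between tasks. The sizes and function name are hypothetical, and the model ignores auto-compaction and cache pricing.

```python
def input_tokens_processed(
    turns_per_task: list[int], tokens_per_turn: int, base: int, clear_between: bool
) -> int:
    """Total input tokens when every request resends the current context."""
    total = 0
    context = base
    for turns in turns_per_task:
        if clear_between:
            context = base  # starting fresh drops earlier tasks from context
        for _ in range(turns):
            context += tokens_per_turn  # assumed constant growth per turn
            total += context
    return total


# Hypothetical: three unrelated tasks of 20 turns each.
tasks = [20, 20, 20]
one_session = input_tokens_processed(tasks, 2_000, 10_000, clear_between=False)
cleared = input_tokens_processed(tasks, 2_000, 10_000, clear_between=True)
print(one_session, cleared)  # 4260000 1860000
```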

The following strategies help you keep context small and reduce per-message costs.

### Manage context proactively

Use `/usage` to check your current token usage, or [configure your status line](/docs/en/statusline#context-window-usage) to display it continuously.

* **Clear between tasks**: Use `/clear` to start fresh when switching to unrelated work. Stale context wastes tokens on every subsequent message. In the terminal, run `/clear <name>` to name the session you're leaving, then `/resume` to return to it.
* **Add custom compaction instructions**: `/compact Focus on code samples and API usage` tells Claude what to preserve during summarization.

You can also customize compaction behavior in the CLAUDE.md file at the root of your project:

```markdown theme={null}
# Compact instructions

When you are using compact, please focus on test output and code changes
```

### Choose the right model

Start with Opus for most coding and other complex, multi-step work, and switch to Sonnet, which costs less than Opus, for lighter, well-scoped tasks. In the terminal, run `/model` to switch models, which also saves your choice as the default. To switch for this session only, press `s` in the `/model` picker.

A switch to Opus also applies to the [subagents that inherit your session's model](/docs/en/model-config#setting-your-model). For simple subagent tasks, specify `model: haiku` in your [subagent configuration](/docs/en/sub-agents#choose-a-model).
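As a minimal sketch, the script below writes a project subagent pinned to Haiku. The `log-summarizer` name, its description, tool list, and prompt are hypothetical, as is the `PROJECT_DIR` variable. Without `PROJECT_DIR`, the script writes to a temporary directory so you can inspect the result first.

```bash theme={null}
#!/bin/bash
# PROJECT_DIR is a hypothetical variable; fall back to a scratch directory
project_dir="${PROJECT_DIR:-$(mktemp -d)}"
agent_file="$project_dir/.claude/agents/log-summarizer.md"
mkdir -p "$(dirname "$agent_file")"

# Hypothetical subagent; `model: haiku` keeps it off the session's model
cat > "$agent_file" <<'EOF'
---
name: log-summarizer
description: Summarizes errors in log files. Use when a log is too long to read inline.
tools: Read, Grep
model: haiku
---

Find the errors in the log file you are given. Report each distinct error once,
with its line number, and omit everything else.
EOF

echo "Wrote $agent_file"
```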

### Reduce MCP server overhead

MCP tool definitions are [deferred by default](/docs/en/mcp#scale-with-mcp-tool-search), so only tool names and server instructions enter context until Claude uses a specific tool. Run `/context` to see what's consuming space.

* **Prefer CLI tools when available**: Tools like `gh`, `aws`, `gcloud`, and `sentry-cli` are still more context-efficient than MCP servers because they don't add any per-tool listing. Claude can run CLI commands directly.
* **Disable unused servers**: Run `/mcp` to see configured servers and disable any you're not actively using.
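A CLI call adds its output to context, so it helps to request only the fields you need. This is one possible sketch using `gh`, assuming it is installed and authenticated. The `open_prs` name, the limit of 10, and the choice of fields are hypothetical.

```bash theme={null}
#!/bin/bash
# Hypothetical wrapper: print one short line per open pull request
open_prs() {
  gh pr list --state open --limit 10 \
    --json number,title \
    --jq '.[] | "\(.number) \(.title)"'
}
```

Run `open_prs` inside a GitHub repository, or ask Claude to run the `gh` command directly.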

### Install code intelligence plugins for typed languages

[Code intelligence plugins](/docs/en/plugins/code-intelligence) give Claude precise symbol navigation instead of text-based search, reducing unnecessary file reads when exploring unfamiliar code. A single "go to definition" call replaces what might otherwise be a grep followed by reading multiple candidate files. Installed language servers also report type errors automatically after edits, so Claude catches mistakes without running a compiler.
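This sketch shows the text-search side of that comparison. It builds a hypothetical three-file project in a temporary directory, where every file mentions `login` but only one defines it.

```bash theme={null}
#!/bin/bash
# Hypothetical project files, removed when the script exits
repo=$(mktemp -d)
trap 'rm -rf "$repo"' EXIT
echo 'export function login(user: string) { return user.length > 0; }' > "$repo/auth.ts"
echo 'import { login } from "./auth"; login("ada");' > "$repo/app.ts"
echo '// TODO: add rate limits to login' > "$repo/notes.ts"

# Text search returns every file that mentions the name
candidates=$(( $(grep -rl 'login' "$repo" | wc -l) ))
# Only one of them holds the definition
definitions=$(( $(grep -rl 'function login' "$repo" | wc -l) ))

echo "$candidates candidates, $definitions definition"  # 3 candidates, 1 definition
```

The narrower pattern works here only because it guesses the declaration syntax. It would miss `const login = ...`, which a language server still resolves.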

### Offload processing to hooks and skills

Custom [hooks](/docs/en/hooks) can preprocess data before Claude sees it. Instead of Claude reading a 10,000-line log file to find errors, a hook can grep for `ERROR` and return only matching lines, reducing context from tens of thousands of tokens to hundreds.
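As a standalone sketch of that filtering step, the script below generates a synthetic 10,000-line log and keeps only the `ERROR` lines. The log format, the rate of one error per 500 lines, and the 50-line cap are assumptions for illustration.

```bash theme={null}
#!/bin/bash
log=$(mktemp)
trap 'rm -f "$log"' EXIT

# Synthetic log (assumed format): every 500th line is an error
awk 'BEGIN {
  for (i = 1; i <= 10000; i++) {
    level = (i % 500 == 0) ? "ERROR" : "INFO"
    print level, "request", i
  }
}' > "$log"

# Keep matching lines with their line numbers, capped in case errors are frequent
filtered=$(grep -n 'ERROR' "$log" | head -n 50)

total=$(( $(wc -l < "$log") ))
kept=$(( $(printf '%s\n' "$filtered" | wc -l) ))
echo "kept $kept of $total lines"  # kept 20 of 10000 lines
```

The line numbers from `grep -n` let Claude read the surrounding lines later, only for the errors that matter.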

This PreToolUse hook trims test output to its last 100 lines:

> [tab] settings.json
>
> Add this to your [settings.json](/docs/en/settings#where-settings-live) to run the hook before every Bash tool call:
>
> ```json theme={null}
> {
>   "hooks": {
>     "PreToolUse": [
>       {
>         "matcher": "Bash",
>         "hooks": [
>           {
>             "type": "command",
>             "command": "~/.claude/hooks/filter-test-output.sh"
>           }
>         ]
>       }
>     ]
>   }
> }
> ```

> [tab] filter-test-output.sh
>
> The hook calls this script. To run it, you need [`jq`](https://jqlang.org/download/) installed. Create the folder with `mkdir -p ~/.claude/hooks`, save the script below as `~/.claude/hooks/filter-test-output.sh`, and make it executable with `chmod +x ~/.claude/hooks/filter-test-output.sh`.
>
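> The script checks whether the command is a plain `npm test`, `pytest`, or `go test` call and, if so, rewrites it to keep only the last 100 lines of output. Commands that contain shell operators such as `&&`, `|`, or `>` pass through unchanged: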
>
> ```bash theme={null}
> #!/bin/bash
> input=$(cat)
> cmd=$(echo "$input" | jq -r '.tool_input.command')
>
> # If running tests, keep only the last 100 lines
> pattern='^(npm test|pytest|go test)( [^;&|<>`$#\\[:cntrl:]]*)?$'
> if [[ "$cmd" =~ $pattern ]]; then
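>   # Keep the last 100 lines. The pipeline exits with tail's status, not the test runner's
>   filtered_cmd="$cmd 2>&1 | tail -n 100"
>   # Replace the command and keep the other Bash input fields
>   echo "$input" | jq --arg filtered "$filtered_cmd" \
>     '{hookSpecificOutput: {hookEventName: "PreToolUse", updatedInput: (.tool_input + {command: $filtered})}}'
> else
>   # Leave any other command unchanged
>   echo "{}"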
> fi
> ```

To verify the setup, run `/hooks` and check that the hook appears under PreToolUse. You can also start Claude Code with `claude --debug-file ./claude-debug.txt` and ask Claude to run `npm test`. When the hook rewrites the command, that log file contains a `modified tool input keys` line listing `command` and the other Bash input fields.
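To check which commands the hook rewrites without starting Claude Code, you can run its pattern against sample commands. This sketch copies the pattern from `filter-test-output.sh`. The `would_rewrite` helper and the sample commands are hypothetical.

```bash theme={null}
#!/bin/bash
# Same pattern as filter-test-output.sh
pattern='^(npm test|pytest|go test)( [^;&|<>`$#\\[:cntrl:]]*)?$'

# Hypothetical helper: print yes if the hook would rewrite the command
would_rewrite() {
  if [[ "$1" =~ $pattern ]]; then echo yes; else echo no; fi
}

would_rewrite 'npm test'                   # yes
would_rewrite 'go test ./...'              # yes
would_rewrite 'npm test && npm run build'  # no (chained command)
would_rewrite 'pytest > out.txt'           # no (redirect)
would_rewrite 'make test'                  # no (runner not in the pattern)
```

To exercise the installed script end to end, pipe it sample input: `echo '{"tool_input":{"command":"npm test"}}' | ~/.claude/hooks/filter-test-output.sh`.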

A [skill](/docs/en/skills) can give Claude domain knowledge so it doesn't have to explore. For example, a "codebase-overview" skill could describe your project's architecture, key directories, and naming conventions. When Claude invokes the skill, it gets this context immediately instead of spending tokens reading multiple files to understand the structure.
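A minimal sketch of such a skill follows. The directories, conventions, and description text are hypothetical, so replace them with your own. `PROJECT_DIR` is also a hypothetical variable, and without it the script writes to a temporary directory.

```bash theme={null}
#!/bin/bash
# PROJECT_DIR is a hypothetical variable; fall back to a scratch directory
project_dir="${PROJECT_DIR:-$(mktemp -d)}"
skill_file="$project_dir/.claude/skills/codebase-overview/SKILL.md"
mkdir -p "$(dirname "$skill_file")"

# Hypothetical content: describe your real layout here
cat > "$skill_file" <<'EOF'
---
name: codebase-overview
description: Project architecture, key directories, and naming conventions. Use before exploring unfamiliar code.
---

Architecture: an HTTP API in src/api calls services in src/services.

Key directories:
- src/api: route handlers
- src/services: business logic
- tests: one test file per source file

Naming: files use kebab-case, and test files end in .test.ts.
EOF

echo "Wrote $skill_file"
```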

### Move instructions from CLAUDE.md to skills

Your [CLAUDE.md](/docs/en/memory) file is loaded into context at session start. If it contains detailed instructions for specific workflows (like PR reviews or database migrations), those tokens are present even when you're doing unrelated work. [Skills](/docs/en/skills) load on demand, only when invoked, so moving specialized instructions into skills keeps your base context smaller. Aim to keep CLAUDE.md under 200 lines by including only essentials.
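To find candidates to move, you can count the lines under each heading. This is a rough sketch: the `section_sizes` helper is hypothetical, and it treats any line that starts with `#` and a space as a heading, including shell comments inside code blocks.

```bash theme={null}
#!/bin/bash
# Hypothetical helper: print "line count<TAB>heading", largest section first
section_sizes() {
  awk '
    BEGIN { section = "(before first heading)" }
    /^#+ / { section = $0 }  # a heading starts a new section
    { count[section]++ }     # the heading line counts toward its own section
    END { for (s in count) printf "%d\t%s\n", count[s], s }
  ' "$1" | sort -rn
}
```

Run `section_sizes CLAUDE.md` and look at the top rows. A long section that covers a single workflow is usually the best one to turn into a skill.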

### Adjust extended thinking

Extended thinking is enabled by default because it significantly improves performance on complex planning and reasoning tasks. Thinking tokens are billed as output tokens, and the default budget can be tens of thousands of tokens per request depending on the model.

For simpler tasks, you can reduce costs by lowering the [effort level](/docs/en/model-config#adjust-effort-level) with `/effort` or in `/model`. To turn thinking off in `/config` instead, check [which models and providers allow it](/docs/en/model-config#where-you-cant-turn-thinking-off).

On models with a [fixed thinking budget](/docs/en/model-config#adaptive-reasoning-and-fixed-thinking-budgets), you can also lower the budget by setting the `MAX_THINKING_TOKENS` [environment variable](/docs/en/env-vars), for example `MAX_THINKING_TOKENS=8000`. Adaptive-reasoning models ignore nonzero budgets, so use effort levels there instead.
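One way to apply the lower budget to a single session is to set the variable only for that command. In this sketch, the `claude_light` name is hypothetical, and it assumes you're using a model with a fixed thinking budget.

```bash theme={null}
#!/bin/bash
# Hypothetical wrapper: lower the thinking budget for this invocation only
claude_light() {
  MAX_THINKING_TOKENS=8000 claude "$@"
}
```

Because the assignment prefixes the command instead of being exported, running plain `claude` afterward keeps your usual budget.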

### Delegate verbose operations to subagents

Running tests, fetching documentation, or processing log files can consume significant context. Delegate these to [subagents](/docs/en/sub-agents#isolate-high-volume-operations) so the verbose output stays in the subagent's context while only a summary returns to your main conversation.

The subagent's own requests still draw on your usage. To spend less on them, [choose a smaller model for a subagent](/docs/en/sub-agents#choose-a-model) or [run every subagent on one model](/docs/en/sub-agents#run-every-subagent-on-one-model).
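Whether delegation pays off depends on how many main-conversation requests follow the verbose output. This sketch compares the two cases. The function names and every token and request count are hypothetical, and it ignores caching and model price differences.

```bash theme={null}
#!/bin/bash
# Assumed sizes in tokens
verbose=30000  # raw test or log output
summary=500    # what the subagent returns
sub_base=5000  # the subagent's own starting context
sub_reads=2    # subagent requests that read the verbose output

# Arg: main-conversation requests that come after the operation
inline_tokens()    { echo $(( verbose * $1 )); }
delegated_tokens() { echo $(( summary * $1 + (sub_base + verbose) * sub_reads )); }

# Long follow-up: delegation reads fewer tokens
echo "$(inline_tokens 15) vs $(delegated_tokens 15)"  # 450000 vs 77500
# One follow-up request: delegation reads more tokens
echo "$(inline_tokens 1) vs $(delegated_tokens 1)"    # 30000 vs 70500
```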

### Manage agent team costs

Agent teams use approximately 7x more tokens than standard sessions when teammates run in plan mode, because each teammate maintains its own context window and runs as a separate Claude instance. Keep team tasks small and self-contained to limit per-teammate token usage. See [agent teams](/docs/en/agent-teams) for details.

### Write specific prompts

Vague requests like "improve this codebase" trigger broad scanning. Specific requests like "add input validation to the login function in auth.ts" let Claude work efficiently with minimal file reads.

### Work efficiently on complex tasks

For longer or more complex work, these habits help you avoid spending tokens on the wrong approach:

* **Use plan mode for complex tasks**: Start in [plan mode](/docs/en/permission-modes#analyze-before-you-edit-with-plan-mode) before implementation. Claude explores the codebase and proposes an approach for your approval, which prevents expensive rework when the initial direction is wrong.
* **Course-correct early**: If Claude starts heading in the wrong direction, press Escape to stop immediately. Use `/rewind` or double-tap Escape to restore conversation and code to a previous checkpoint.
* **Give verification targets**: Include test cases, paste screenshots, or define expected output in your prompt. When Claude can verify its own work, it catches issues before you need to request fixes.
* **Test incrementally**: Write one file, test it, then continue. This catches issues before later work builds on them.

## Background token usage

Session recap and idle compaction can use tokens while you're idle. See [session recap](/docs/en/interactive-mode#session-recap) and [idle compaction](/docs/en/settings-reference#idlecompaction) for when each runs and how to turn it off.

When prompt suggestions are on, Claude Code also sends a short request to your session's model after Claude responds, asking it to [suggest your next prompt](/docs/en/interactive-mode#prompt-suggestions). That request reuses the conversation's prompt cache, so it is mostly cache reads plus a few output tokens. Claude Code [skips it while your account is close to or at its usage limit](/docs/en/interactive-mode#when-claude-code-skips-suggestions). To stop these requests, [turn prompt suggestions off](/docs/en/interactive-mode#turn-prompt-suggestions-off).

## Why usage climbs in a long session

A session that has been open for hours can use far more of your plan limits than your activity suggests, usually for one of these reasons:

* **Long context**: Claude reads your full conversation on every request, and each batch of tool results starts another request. With [prompt caching](/docs/en/prompt-caching), Claude Code re-reads that history at the [cached token rate](https://platform.claude.com/docs/en/about-claude/pricing). A one-line question in a session that has been open all day still draws usage for the whole conversation. See [Manage context proactively](#manage-context-proactively) for ways to keep your context small
* **Cache misses**: after a break longer than the [cache lifetime](/docs/en/prompt-caching#cache-lifetime), the next request misses the cache and reprocesses your full context. See [which lifetime your requests get](/docs/en/prompt-caching#which-ttl-each-request-gets) and [the controls for setting it](/docs/en/prompt-caching#choose-the-ttl-yourself)
* **Scheduled tasks**: a [session-scoped scheduled task](/docs/en/scheduled-tasks) fires on its interval while the session is idle, and Claude reads your full context each time
* **Background command check-ins**: if you see `Background command "<description>" is still running`, Claude is checking on a [background command](/docs/en/interactive-mode#background-bash-commands) that stopped producing output while you were away from the terminal. Check-ins on a subagent's commands don't show that message. Each check-in reads the full context. To end check-ins, stop the command from `/tasks`. If you see the message, you can instead reply to Claude, which ends the check-ins and keeps the command running
* **Cross-session messages**: Claude Code delivers a [message from another of your sessions](/docs/en/cross-session-messaging) as a new turn when this session sits idle, and Claude reads your full context each time. To hold inbound messages instead of delivering them, set [`crossSessionInbound`](/docs/en/settings-reference#crosssessioninbound) to `hold`
* **Goal check-ins**: while background work keeps an active [goal](/docs/en/goal) waiting, Claude Code [asks Claude to check on that work](/docs/en/goal#background-work-defers-evaluation). Each idle check-in is a new turn that reads your full context, at most three per goal between your prompts. To turn check-ins off, set [`CLAUDE_CODE_GOAL_CHECKIN_MINUTES`](/docs/en/env-vars) to `0`
* **Subagents and workflows**: every subagent, and every agent a [dynamic workflow](/docs/en/workflows#cost) spawns, sends its own requests on top of the main conversation's. The [attribution breakdown](#plan-usage-breakdown) shows the subagent share
* **Agent teammates**: each [teammate](#agent-team-token-costs) sends its own requests while it works
* **Compaction**: `/compact` reads the conversation it summarizes, so [compacting a large context](/docs/en/prompt-caching#compacting-the-conversation) is itself a large request. When you want a fresh start instead of continuity, `/clear` costs nothing
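Two of these idle triggers, cross-session messages and goal check-ins, can be turned off through settings. This sketch writes both values to a temporary file for you to merge into your `settings.json`. It assumes you set the environment variable through the `env` key, so check the settings reference for which settings files accept each value.

```bash theme={null}
#!/bin/bash
# Write to a scratch file so an existing settings.json isn't overwritten
fragment=$(mktemp)

# crossSessionInbound holds inbound messages; 0 turns goal check-ins off.
# Assumption: the variable is supplied through the env key.
cat > "$fragment" <<'EOF'
{
  "crossSessionInbound": "hold",
  "env": {
    "CLAUDE_CODE_GOAL_CHECKIN_MINUTES": "0"
  }
}
EOF

cat "$fragment"
```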

To see what to change on a Pro, Max, Ultra, Team, or Enterprise plan, run [`/usage`](#plan-usage-breakdown) at the Claude Code prompt. Its breakdown recommends a change for behaviors that account for 10% or more of your recent usage, such as long context and cache misses.

## Understanding changes in Claude Code behavior

Claude Code regularly receives updates that may change how features work, including cost reporting. Run `claude --version` to check your current version.

For billing questions about your account, contact Anthropic support. See [How to get support](https://support.claude.com/en/articles/9015913-how-to-get-support) for the steps and who can reach a human agent on each plan.