# Data usage
Source: https://code.claude.com/docs/en/data-usage

Learn about Anthropic's data usage policies for Claude

## Data policies

### Data training policy

**Consumer users (Free, Pro, Max, and Ultra plans)**:
You choose whether your data can be used to improve future Claude models. When this setting is on, we train new models using data from Free, Pro, Max, and Ultra accounts, including when you use Claude Code from these accounts.

**Commercial users**: (Team and Enterprise plans, API, 3rd-party platforms, and Claude Gov) maintain existing policies: Anthropic does not train generative models using code or prompts sent to Claude Code under commercial terms, unless the customer has chosen to provide their data to us for model improvement (for example, the [Development Partner Program](https://support.claude.com/en/articles/11174108-about-the-development-partner-program)).

### Development Partner Program

If you explicitly opt in to providing us with training materials, such as through the [Development Partner Program](https://support.claude.com/en/articles/11174108-about-the-development-partner-program), we may use those materials to train our models. An organization admin can expressly opt in to the Development Partner Program for their organization. This program is available only for the Anthropic first-party API, not for Amazon Bedrock or Google Cloud's Agent Platform users.

### Feedback using the `/feedback` command

If you choose to send us feedback about Claude Code using the `/feedback` command, we may use your feedback to improve our products and services. Transcripts shared via `/feedback` are retained for 5 years. The same period applies to `/bug` and `/share`, which report through the same path.

### Session quality surveys

When you see the "How is Claude doing this session?" prompt in Claude Code, responding to this survey, including selecting "Dismiss", records only your rating. We do not collect or store any conversation transcripts, inputs, outputs, or other session data as part of the rating prompt itself. Unlike thumbs up/down feedback or `/feedback` reports, this session quality survey is a simple product satisfaction metric.

After the rating prompt, you may see a separate follow-up asking "Can Anthropic look at your session transcript to help us improve Claude Code?". This is an optional second step distinct from the rating:

* **Yes**: uploads your conversation transcript, any subagent transcripts, and the raw session log file from disk to Anthropic. Known API key and token patterns are redacted before upload. Source code, file contents, and other conversation content are uploaded as-is. Shared transcripts are retained for up to 6 months. On Amazon Bedrock, Google Cloud's Agent Platform, Microsoft Foundry, and signed-in [Claude apps gateway](/docs/en/claude-apps-gateway) sessions, **Yes** writes the same payload to a local archive under `~/.claude/feedback-bundles/` instead of uploading; nothing leaves your machine until you forward that file.
* **No**: declines without sending anything.
* **Don't ask again**: declines and stops this follow-up from appearing in future sessions.

Nothing is uploaded unless you explicitly select **Yes**. The follow-up never appears when your organization has [zero data retention](/docs/en/zero-data-retention), when organization policy disables product feedback, or when `CLAUDE_CODE_DISABLE_NONESSENTIAL_TRAFFIC` is set. Your responses to this survey, including session transcripts submitted after the rating prompt, do not affect your data training preferences and cannot be used to train our AI models.
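
The rules above can be read as a short decision sequence. The following is a minimal sketch of that reading, not Claude Code's source. The `Session` type, the provider labels, and the returned strings are hypothetical names introduced for illustration.

```python
from dataclasses import dataclass

# Hypothetical labels for the providers where "Yes" writes a local archive.
LOCAL_ARCHIVE_PROVIDERS = {"bedrock", "agent_platform", "foundry", "apps_gateway"}


@dataclass
class Session:
    """Hypothetical summary of the settings that affect the follow-up."""
    provider: str
    zero_data_retention: bool = False
    feedback_disabled_by_policy: bool = False
    nonessential_traffic_disabled: bool = False


def transcript_outcome(session: Session, answer: str) -> str:
    """Return what happens to the transcript for a given answer."""
    # Any one of these conditions suppresses the follow-up entirely.
    if (session.zero_data_retention
            or session.feedback_disabled_by_policy
            or session.nonessential_traffic_disabled):
        return "not_shown"
    # "No" and "Don't ask again" both send nothing.
    if answer != "yes":
        return "nothing_sent"
    if session.provider in LOCAL_ARCHIVE_PROVIDERS:
        return "local_archive"
    return "uploaded"


print(transcript_outcome(Session("bedrock"), "yes"))  # local_archive
```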

To disable these surveys, set `CLAUDE_CODE_DISABLE_FEEDBACK_SURVEY=1`. The survey is also disabled when `DISABLE_TELEMETRY`, `DO_NOT_TRACK`, or `CLAUDE_CODE_DISABLE_NONESSENTIAL_TRAFFIC` is set.

Organizations that block non-essential traffic but capture survey responses through their own [OpenTelemetry collector](/docs/en/monitoring-usage) can opt the survey back in by setting `CLAUDE_CODE_ENABLE_FEEDBACK_SURVEY_FOR_OTEL=1`. The survey then logs ratings to the configured collector only. The transcript-share follow-up and all other Anthropic-bound feedback traffic stay disabled.

To control frequency instead of disabling, set [`feedbackSurveyRate`](/docs/en/settings-reference#feedbacksurveyrate) in your settings file to a probability between `0` and `1`.
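
Because several variables interact, a small sketch can help you predict the result for a given environment. The `survey_mode` helper is hypothetical, and it handles variables that are either unset or set to `1`. The explicit disable variable takes precedence, and the OpenTelemetry opt-in applies when `CLAUDE_CODE_DISABLE_NONESSENTIAL_TRAFFIC`, `DISABLE_TELEMETRY`, or `DO_NOT_TRACK` is set. The rate `0.1` is an arbitrary example.

```python
import json
from typing import Mapping


def survey_mode(env: Mapping[str, str]) -> str:
    """Hypothetical helper: return "on", "off", or "otel_only"."""
    # The explicit survey opt-out takes precedence over the OpenTelemetry opt-in.
    if env.get("CLAUDE_CODE_DISABLE_FEEDBACK_SURVEY") == "1":
        return "off"
    # The OpenTelemetry opt-in applies when any of these three is set.
    blockers = (
        "DISABLE_TELEMETRY",
        "DO_NOT_TRACK",
        "CLAUDE_CODE_DISABLE_NONESSENTIAL_TRAFFIC",
    )
    if any(env.get(name) == "1" for name in blockers):
        otel = env.get("CLAUDE_CODE_ENABLE_FEEDBACK_SURVEY_FOR_OTEL") == "1"
        return "otel_only" if otel else "off"
    return "on"


# Lower the frequency instead of disabling (0.1 is an example probability).
settings_fragment = json.dumps({"feedbackSurveyRate": 0.1})
print(settings_fragment)  # {"feedbackSurveyRate": 0.1}
```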

### Data retention

Anthropic retains Claude Code data based on your account type and preferences.

**Consumer users (Free, Pro, Max, and Ultra plans)**:

* Users who allow data use for model improvement: 5-year retention period to support model development and safety improvements
* Users who don't allow data use for model improvement: 30-day retention period
* Privacy settings can be changed at any time at [claude.ai/settings/data-privacy-controls](https://claude.ai/settings/data-privacy-controls).

**Commercial users (Team, Enterprise, and API)**:

* Standard: 30-day retention period
* [Zero data retention](/docs/en/zero-data-retention) (ZDR): available to qualified accounts for Claude Code on Claude for Enterprise. ZDR is not included in the standard Enterprise plan; your account team enables it per organization after confirming eligibility.
* Local caching: Claude Code clients store session transcripts locally in plaintext under `~/.claude/projects/` for 30 days by default to enable session resumption. Adjust the period with `cleanupPeriodDays`. See [application data](/docs/en/claude-directory#application-data) for what's stored and how to clear it.

  Transcripts of sessions started or most recently continued in Claude Desktop or Cowork are [exempt from that limit by default](/docs/en/claude-directory#cleaned-up-automatically).
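
Before changing `cleanupPeriodDays`, you may want to see which local files are older than a candidate period. This read-only sketch deletes nothing. It assumes file modification time is a reasonable proxy for age, which may differ from how Claude Code decides, and it does not account for the Claude Desktop and Cowork exemption. The `files_older_than` helper and the 7-day value are illustrative.

```python
import json
import time
from pathlib import Path

SECONDS_PER_DAY = 86_400


def files_older_than(root: Path, days: int) -> list[Path]:
    """Hypothetical helper: list files under root not modified in `days` days."""
    if not root.is_dir():
        return []
    # Assumption: modification time approximates transcript age.
    cutoff = time.time() - days * SECONDS_PER_DAY
    return sorted(p for p in root.rglob("*")
                  if p.is_file() and p.stat().st_mtime < cutoff)


candidate_days = 7  # example value; the default period is 30 days
old_files = files_older_than(Path.home() / ".claude" / "projects", candidate_days)
print(f"{len(old_files)} files are older than {candidate_days} days")
print(json.dumps({"cleanupPeriodDays": candidate_days}))
```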

You can delete individual cloud sessions at any time. Deleting a session permanently removes the session's event data. For instructions on how to delete sessions, see [Delete sessions](/docs/en/claude-code-on-the-web#delete-sessions).

You can also ask Anthropic to delete its copies of the sessions you ran on your computer with your claude.ai account. Search **Settings** on claude.ai for **Delete sessions stored by Anthropic**, then select **Delete**. Selecting **Delete** can also remove your [Remote Control](/docs/en/remote-control) sessions from [claude.ai/code](https://claude.ai/code). If any remain there or in your [archived sessions](/docs/en/claude-code-on-the-web#find-an-archived-session), [delete them](/docs/en/claude-code-on-the-web#delete-sessions) the same way as cloud sessions.

Learn more about data retention practices in our [Privacy Center](https://privacy.anthropic.com/).

For full details, please review our [Commercial Terms of Service](https://www.anthropic.com/legal/commercial-terms) (for Team, Enterprise, and API users) or [Consumer Terms](https://www.anthropic.com/legal/consumer-terms) (for Free, Pro, Max, and Ultra users) and [Privacy Policy](https://www.anthropic.com/legal/privacy).

## Data access

First-party users can learn more about what data is logged for [local Claude Code](#local-claude-code-data-flow-and-dependencies) and [remote Claude Code](#cloud-execution-data-flow-and-dependencies). [Remote Control](/docs/en/remote-control) sessions follow the local data flow because all execution happens on your machine; while connected, the session transcript is also stored on Anthropic servers to sync the conversation across devices, as described in [Connection and security](/docs/en/remote-control#connection-and-security). For remote Claude Code, Claude accesses only the repository where you start your session. It does not access repositories that you have connected but have not started a session in.

## Local Claude Code: Data flow and dependencies

The diagram below shows how Claude Code connects to external services during installation and normal operation. Solid lines indicate required connections, while dashed lines represent optional or user-initiated data flows.

![Diagram showing Claude Code's external connections: install/update connects to the distribution server, and user requests connect to Anthropic's Console auth and public-api, with optional telemetry flows carrying metrics and error reports to Anthropic and third-party services. Feedback sent with /feedback goes to Google Cloud Storage and optionally creates a GitHub issue](https://mintcdn.com/claude-code/gL7ZNMqlDOLl_1GR/images/claude-code-data-flow.svg?fit=max\&auto=format\&n=gL7ZNMqlDOLl_1GR\&q=85\&s=edc3b9dc49e97cadd7dcd868da5b8a4e)

Claude Code runs locally. To interact with the LLM, Claude Code sends data over the network. This data includes all user prompts and model outputs, encrypted in transit via TLS 1.2+. Claude Code is compatible with most popular VPNs and LLM proxies.
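
If you want to confirm that your network path supports TLS 1.2 or later, one option is a quick handshake test with Python's standard `ssl` module. This sketch is independent of Claude Code, the helper names are hypothetical, and it opens a direct socket, so it does not pass through an explicitly configured HTTP proxy.

```python
import socket
import ssl


def tls12_context() -> ssl.SSLContext:
    """Hypothetical helper: a verifying context that refuses TLS below 1.2."""
    context = ssl.create_default_context()
    context.minimum_version = ssl.TLSVersion.TLSv1_2
    return context


def negotiated_tls_version(host: str, port: int = 443):
    """Connect directly to host and return the negotiated protocol name."""
    with socket.create_connection((host, port), timeout=5) as sock:
        with tls12_context().wrap_socket(sock, server_hostname=host) as tls:
            return tls.version()
```

Calling `negotiated_tls_version("api.anthropic.com")` returns the protocol name on success and raises an `ssl.SSLError` if the handshake fails.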

Encryption at rest depends on your model provider:

| Provider | Encryption at rest |
| - | - |
| Anthropic API | Infrastructure-level disk encryption (AES-256). Enable [zero data retention](/docs/en/zero-data-retention) for no server-side persistence. |
| Amazon Bedrock | AES-256 with AWS-managed keys. Customer-managed keys available via AWS KMS. |
| Google Cloud's Agent Platform | Google-managed encryption keys. CMEK available. |
| Microsoft Foundry | Depends on the deployment's [hosting option](https://platform.claude.com/docs/en/build-with-claude/claude-in-microsoft-foundry#hosting-options). For Hosted on Azure deployments, see [where data is processed and stored](https://platform.claude.com/docs/en/build-with-claude/claude-in-microsoft-foundry#hosting-options). For Hosted on Anthropic deployments, requests route to Anthropic infrastructure with AES-256 disk encryption. |

Claude Code is built on Anthropic's APIs. For details on API security controls, including API logging procedures, see the compliance artifacts in the [Anthropic Trust Center](https://trust.anthropic.com).

## Cloud execution: Data flow and dependencies

[Cloud sessions](/docs/en/claude-code-on-the-web) run their shell commands and file edits in Anthropic-managed virtual machines by default. Sessions your organization routes to a [self-hosted environment](/docs/en/self-hosted-environments) run on infrastructure you control. For what stays on your machines and what still goes to Anthropic, see [What stays on your infrastructure](/docs/en/self-hosted-environments#what-stays-on-your-infrastructure). In Anthropic-hosted cloud sessions:

* **Code and data storage:** Your repository is cloned into the session's isolated VM. Anthropic stores the session transcript so you can return to the session later. Code and session data are subject to the [retention and usage policies](#data-retention) for your account type.
* **Credentials:** GitHub credentials are stored encrypted on Anthropic's servers and never enter the VM. GitHub traffic from the VM goes through an Anthropic proxy that attaches them on the server side.
* **Network traffic:** Outbound traffic from the session's VM goes through a [security proxy](/docs/en/cloud-environments#security-proxy) for logging and abuse prevention.
* **Session data:** Prompts, code changes, and outputs follow the same data policies as local Claude Code usage.
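
The credential handling above follows a common pattern: the VM sends a request with no secret, and a proxy adds the secret before forwarding it. The sketch below illustrates that general pattern only and is not Anthropic's proxy. The host list, the bearer header format, and the `attach_credentials` function are all assumptions.

```python
from urllib.parse import urlsplit

# Assumption: the hosts treated as GitHub traffic.
GITHUB_HOSTS = {"github.com", "api.github.com"}


def attach_credentials(url: str, headers: dict, token: str) -> dict:
    """Hypothetical proxy step: return the headers to forward upstream."""
    forwarded = dict(headers)  # copy, so the VM's headers never hold the token
    parts = urlsplit(url)
    # Attach the token only for HTTPS requests to an exact GitHub hostname.
    if parts.scheme == "https" and parts.hostname in GITHUB_HOSTS:
        forwarded["Authorization"] = f"Bearer {token}"  # assumed header format
    return forwarded


vm_headers = {"Accept": "application/json"}
upstream = attach_credentials("https://api.github.com/user", vm_headers, "demo")
print("Authorization" in vm_headers, "Authorization" in upstream)  # False True
```

Matching the exact hostname matters in this pattern: a lookalike such as `github.com.example.net` receives no token.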

For security details about cloud execution, see [Security](/docs/en/security#cloud-execution-security).

## Telemetry services

Claude Code sends two kinds of operational telemetry: usage metrics and error reports. You can turn each off individually with the environment variables below, or disable all non-essential traffic at once by setting `CLAUDE_CODE_DISABLE_NONESSENTIAL_TRAFFIC`. Setting `DISABLE_TELEMETRY` or `CLAUDE_CODE_DISABLE_NONESSENTIAL_TRAFFIC` also disables feature-flag evaluation, which can make [Remote Control](/docs/en/remote-control#requirements) unavailable; `DISABLE_ERROR_REPORTING` doesn't.

**Metrics**: latency, reliability, and usage patterns, sent to Anthropic and to third-party logging infrastructure over TLS. Metrics never include your code, prompts, or file paths. Set `DISABLE_TELEMETRY=1` to opt out.

**Error reports**: error messages and stack traces from Claude Code's own internals, sent to a third-party error tracking service over TLS. Claude Code redacts known patterns of secrets, file paths, email addresses, and other personal information before anything leaves your machine. Set `DISABLE_ERROR_REPORTING=1` to opt out.
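
The three opt-out variables overlap, so this minimal sketch shows what each one switches off. It covers only the opt-outs, not provider defaults or account eligibility. The `allowed_by_opt_outs` helper and its keys are hypothetical, and it handles variables that are either unset or set to `1`.

```python
from typing import Mapping


def allowed_by_opt_outs(env: Mapping[str, str]) -> dict:
    """Hypothetical helper: True means the opt-outs leave the feature allowed."""
    # Handles variables that are either unset or set to "1".
    all_off = env.get("CLAUDE_CODE_DISABLE_NONESSENTIAL_TRAFFIC") == "1"
    telemetry_off = all_off or env.get("DISABLE_TELEMETRY") == "1"
    errors_off = all_off or env.get("DISABLE_ERROR_REPORTING") == "1"
    return {
        "metrics": not telemetry_off,
        "error_reports": not errors_off,
        # DISABLE_ERROR_REPORTING doesn't disable feature-flag evaluation.
        "feature_flags": not telemetry_off,
    }


print(allowed_by_opt_outs({"DISABLE_ERROR_REPORTING": "1"}))
# {'metrics': True, 'error_reports': False, 'feature_flags': True}
```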

Error reporting is on only when all of these apply:

* you sign in with a Claude Pro, Max, or Ultra subscription
* you're running Claude Code v2.1.198 or later
* you're connecting directly to the Claude API
* your organization doesn't have a zero data retention or HIPAA agreement
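
The conditions above can be sketched as a single predicate. The function name, parameters, and plan labels are hypothetical, and the version parsing assumes a plain `major.minor.patch` string.

```python
MIN_VERSION = (2, 1, 198)
ELIGIBLE_PLANS = {"pro", "max", "ultra"}  # hypothetical labels


def error_reporting_eligible(plan: str, version: str, direct_api: bool,
                             zdr: bool, hipaa: bool) -> bool:
    """Hypothetical helper: True only when all four conditions hold."""
    # Assumption: version looks like "2.1.198" or "v2.1.198".
    parsed = tuple(int(part) for part in version.lstrip("v").split("."))
    return (plan in ELIGIBLE_PLANS
            and parsed >= MIN_VERSION
            and direct_api
            and not (zdr or hipaa))


print(error_reporting_eligible("pro", "v2.1.99", True, False, False))  # False
```

Versions are compared as integer tuples because a string comparison would wrongly rank `2.1.99` above `2.1.198`.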

When you run the `/feedback` command, a copy of your conversation history including code is sent to Anthropic. The `/bug` and `/share` commands submit through the same path.

Before submitting a report from the feedback dialog, you choose how much history to include:

* The current session only, which is the default
* The current session plus other sessions from the same project over the last 24 hours or 7 days

The report is encrypted in transit via TLS and stored in Google Cloud Storage, which encrypts data at rest by default. Optionally, a GitHub issue is created in the public repository. To opt out, set the `DISABLE_FEEDBACK_COMMAND` environment variable to `1`.

When you use a third-party provider such as Amazon Bedrock or Google Cloud's Agent Platform, or have no Anthropic credentials configured, `/feedback` writes the report to a local archive under `~/.claude/feedback-bundles/` instead of sending it to Anthropic. Known API key and token patterns are redacted before the archive is written. Nothing leaves your machine until you send that file to your Anthropic account representative or attach it to a support request.
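
Pattern-based redaction removes only strings that match a known shape, so it can be worth reviewing an archive before you forward it. This sketch illustrates that limit with regular expressions. The patterns and the `redact` helper are made up for illustration and are not the ones Claude Code uses.

```python
import re

# Hypothetical patterns, not Claude Code's actual redaction rules.
SECRET_PATTERNS = [
    re.compile(r"sk-demo-[A-Za-z0-9]{8,}"),
    re.compile(r"Bearer\s+[A-Za-z0-9._-]+"),
]


def redact(text: str) -> str:
    """Replace every match of a known pattern with a placeholder."""
    for pattern in SECRET_PATTERNS:
        text = pattern.sub("[REDACTED]", text)
    return text


print(redact('key = "sk-demo-abcd1234efgh"'))  # key = "[REDACTED]"
# A secret with no recognizable shape passes through unchanged.
print(redact('db_password = "hunter2"'))  # db_password = "hunter2"
```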

## Default behaviors by API provider

By default, metrics, error reports, and `/feedback` reports to Anthropic are disabled when you use Amazon Bedrock, Google Cloud's Agent Platform, Microsoft Foundry, or Claude Platform on AWS. Session quality surveys and the WebFetch domain safety check are exceptions and run regardless of provider. On a signed-in [Claude apps gateway](/docs/en/claude-apps-gateway) session, the gateway credential itself disables usage analytics, error reporting, and survey ratings to Anthropic, with no setting to re-enable them.

You can opt out of all non-essential traffic at once, including surveys, by setting `CLAUDE_CODE_DISABLE_NONESSENTIAL_TRAFFIC`. This variable doesn't affect the WebFetch check or official plugin marketplace auto-install; each has its own opt-out: `skipWebFetchPreflight` in [settings](/docs/en/settings) for WebFetch, and `CLAUDE_CODE_DISABLE_OFFICIAL_MARKETPLACE_AUTOINSTALL` for the marketplace.

Here are the full default behaviors:

| Service | Claude API | Google Cloud's Agent Platform API | Amazon Bedrock API | Microsoft Foundry API | Claude Platform on AWS |
| - | - | - | - | - | - |
| **Metrics** | Default on. `DISABLE_TELEMETRY=1` to disable. | Default off when `CLAUDE_CODE_USE_VERTEX=1`. | Default off when `CLAUDE_CODE_USE_BEDROCK=1`. | Default off when `CLAUDE_CODE_USE_FOUNDRY=1`. | Default off when `CLAUDE_CODE_USE_ANTHROPIC_AWS=1`. |
| **Error reports** | On for Pro, Max, and Ultra sign-ins on v2.1.198+, otherwise off. `DISABLE_ERROR_REPORTING=1` to disable. | Default off when `CLAUDE_CODE_USE_VERTEX=1`. | Default off when `CLAUDE_CODE_USE_BEDROCK=1`. | Default off when `CLAUDE_CODE_USE_FOUNDRY=1`. | Default off when `CLAUDE_CODE_USE_ANTHROPIC_AWS=1`. |
| **`/feedback` reports** | Default on. `DISABLE_FEEDBACK_COMMAND=1` to disable. | Default off when `CLAUDE_CODE_USE_VERTEX=1`. | Default off when `CLAUDE_CODE_USE_BEDROCK=1`. | Default off when `CLAUDE_CODE_USE_FOUNDRY=1`. | Default off when `CLAUDE_CODE_USE_ANTHROPIC_AWS=1`. |
| **Session quality surveys** | Default on. `CLAUDE_CODE_DISABLE_FEEDBACK_SURVEY=1` to disable. | Default on. `CLAUDE_CODE_DISABLE_FEEDBACK_SURVEY=1` to disable. | Default on. `CLAUDE_CODE_DISABLE_FEEDBACK_SURVEY=1` to disable. | Default on. `CLAUDE_CODE_DISABLE_FEEDBACK_SURVEY=1` to disable. | Default on. `CLAUDE_CODE_DISABLE_FEEDBACK_SURVEY=1` to disable. |
| **WebFetch domain safety check** | Default on. `skipWebFetchPreflight: true` in [settings](/docs/en/settings) to disable. | Default on. `skipWebFetchPreflight: true` in [settings](/docs/en/settings) to disable. | Default on. `skipWebFetchPreflight: true` in [settings](/docs/en/settings) to disable. | Default on. `skipWebFetchPreflight: true` in [settings](/docs/en/settings) to disable. | Default on. `skipWebFetchPreflight: true` in [settings](/docs/en/settings) to disable. |

You can set any of these environment variables under the `env` key of `settings.json` and check that file in (see [settings reference](/docs/en/settings-reference)).
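
As a minimal sketch, the following merges opt-out variables into an existing settings object without discarding what is already there. It assumes variables live under a top-level `env` key with string values and that `"1"` is accepted for both variables; confirm this against the settings reference. The `with_env` helper and `EXISTING_VAR` are hypothetical.

```python
import json


def with_env(settings: dict, variables: dict) -> dict:
    """Hypothetical helper: return a copy of settings with variables merged in."""
    merged = dict(settings)
    # Assumption: environment variables go under a top-level "env" key.
    merged["env"] = {**settings.get("env", {}), **variables}
    return merged


current = {"env": {"EXISTING_VAR": "keep"}}  # placeholder for your settings
updated = with_env(current, {
    "CLAUDE_CODE_DISABLE_NONESSENTIAL_TRAFFIC": "1",
    # Not covered by the variable above, so it needs its own entry.
    "CLAUDE_CODE_DISABLE_OFFICIAL_MARKETPLACE_AUTOINSTALL": "1",
})
print(json.dumps(updated, indent=2))
```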

When a host platform sets `CLAUDE_CODE_PROVIDER_MANAGED_BY_HOST`, metrics default to on for Google Cloud's Agent Platform, Amazon Bedrock, Microsoft Foundry, and Claude Platform on AWS, and follow the standard `DISABLE_TELEMETRY` opt-out. Error reporting and `/feedback` reports remain off by default on those providers.
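
Combining the provider defaults with the host override, the metrics behavior can be sketched as follows. The `metrics_enabled` helper is hypothetical, it assumes any non-empty value counts as "set" for the opt-out and host variables, and it ignores Claude apps gateway sessions.

```python
from typing import Mapping

PROVIDER_VARS = (
    "CLAUDE_CODE_USE_VERTEX",
    "CLAUDE_CODE_USE_BEDROCK",
    "CLAUDE_CODE_USE_FOUNDRY",
    "CLAUDE_CODE_USE_ANTHROPIC_AWS",
)


def metrics_enabled(env: Mapping[str, str]) -> bool:
    """Hypothetical helper: predict whether metrics are sent."""
    # Assumption: any non-empty value counts as set. Opt-outs apply first.
    if (env.get("DISABLE_TELEMETRY")
            or env.get("CLAUDE_CODE_DISABLE_NONESSENTIAL_TRAFFIC")):
        return False
    # These providers default to off unless a host platform manages them.
    if any(env.get(name) == "1" for name in PROVIDER_VARS):
        return bool(env.get("CLAUDE_CODE_PROVIDER_MANAGED_BY_HOST"))
    return True  # Claude API default


print(metrics_enabled({"CLAUDE_CODE_USE_BEDROCK": "1"}))  # False
```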

### WebFetch domain safety check

Before fetching a URL, the WebFetch tool sends the requested hostname to `api.anthropic.com` to check it against a safety blocklist maintained by Anthropic. Only the hostname is sent, not the full URL, path, or page contents. Claude Code caches a hostname that passes the check for five minutes, and re-checks a blocked or failed hostname on the next request.
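
This behavior amounts to a time-limited cache that stores only passing results. The following is a minimal sketch of that idea, not WebFetch's source. The `PreflightCache` class is hypothetical, the `is_allowed` callback stands in for the network call, and modeling a failed check as an `OSError` is an assumption.

```python
import time
from typing import Callable
from urllib.parse import urlsplit

TTL_SECONDS = 5 * 60


class PreflightCache:
    """Hypothetical cache that remembers passing hostnames for five minutes."""

    def __init__(self, is_allowed: Callable[[str], bool],
                 clock: Callable[[], float] = time.monotonic):
        self._is_allowed = is_allowed  # stand-in for the blocklist lookup
        self._clock = clock
        self._passed_at: dict = {}

    def check(self, url: str) -> bool:
        host = urlsplit(url).hostname  # path and query are never passed on
        passed_at = self._passed_at.get(host)
        if passed_at is not None and self._clock() - passed_at < TTL_SECONDS:
            return True
        try:
            allowed = self._is_allowed(host)
        except OSError:  # assumption: a failed check raises OSError
            return False  # not cached, so the next request re-checks
        if allowed:
            self._passed_at[host] = self._clock()
        return allowed


sent = []


def fake_lookup(host: str) -> bool:
    """Record what was sent and block one made-up hostname."""
    sent.append(host)
    return host != "blocked.example"


cache = PreflightCache(fake_lookup)
for url in ("https://ok.example/a?q=1", "https://ok.example/b",
            "https://blocked.example/", "https://blocked.example/"):
    cache.check(url)
print(sent)  # ['ok.example', 'blocked.example', 'blocked.example']
```

The passing hostname is looked up once for two URLs, while the blocked hostname is looked up on every request.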

This check runs regardless of which model provider you use and is not affected by `CLAUDE_CODE_DISABLE_NONESSENTIAL_TRAFFIC`. If your network blocks `api.anthropic.com`, WebFetch requests fail until you either allowlist the domain or set `skipWebFetchPreflight: true` in [settings](/docs/en/settings). Disabling the check means WebFetch attempts to retrieve any URL without consulting the blocklist, so combine it with [`WebFetch` permission rules](/docs/en/permissions#webfetch) if you need to restrict which domains Claude can reach.
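
As a sketch of that combination, the following builds a settings fragment that skips the check and adds per-domain rules. It assumes rules take the form `WebFetch(domain:...)` in `allow` and `deny` lists under a `permissions` key; confirm the syntax and rule precedence on the permissions page. The helper and both domains are placeholders.

```python
import json


def webfetch_rule(domain: str) -> str:
    """Hypothetical helper. Assumption: rules use the WebFetch(domain:...) form."""
    return f"WebFetch(domain:{domain})"


settings = {
    "skipWebFetchPreflight": True,  # a settings key, not an environment variable
    "permissions": {
        "allow": [webfetch_rule("docs.example.com")],      # placeholder domain
        "deny": [webfetch_rule("untrusted.example.com")],  # placeholder domain
    },
}
print(json.dumps(settings, indent=2))
```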