# Development containers
Source: https://code.claude.com/docs/en/devcontainer

Run Claude Code inside a dev container for consistent, isolated environments across your team.

A [development container](https://containers.dev/), or dev container, lets you define an identical, isolated environment that every engineer on your team can run. With Claude Code installed in that container, commands Claude runs execute inside it rather than on the host machine, while edits to your project files appear in your local repository as you work.

This page covers [installing Claude Code in a dev container](#add-claude-code-to-your-dev-container), then a set of self-contained configuration topics: persisting authentication across rebuilds, enforcing organization policy, restricting network egress, and running without permission prompts. Read the ones that match your setup.

> [!WARNING]
>
> While the dev container provides substantial protections, no system is completely immune to all attacks.
> When Claude Code runs with `--dangerously-skip-permissions`, a dev container does not prevent a malicious project from exfiltrating anything accessible inside the container, including the Claude Code credentials stored in [`~/.claude`](/docs/en/claude-directory).
> Use dev containers only with trusted repositories, and monitor Claude's activities.
> Avoid mounting host secrets such as `~/.ssh` or cloud credential files into the container; prefer repository-scoped or short-lived tokens.

> **How dev containers work with your editor**
>
> ![Diagram showing an editor on the host connecting to a Docker dev container. Claude Code, the terminal, and build tools run inside the container. The host repository is bind-mounted into the container as the workspace.](https://mintcdn.com/claude-code/gL7ZNMqlDOLl_1GR/images/devcontainer-architecture.svg?fit=max\&auto=format\&n=gL7ZNMqlDOLl_1GR\&q=85\&s=5d77e61d125620732a3ea86d5c298171)
>
> A dev container runs as a Docker container, either on your machine or on a cloud host such as GitHub Codespaces. An editor that supports the Dev Containers spec, such as VS Code, GitHub Codespaces, a JetBrains IDE, or Cursor, connects to that container: you browse and edit files in the editor as usual, but the integrated terminal, language servers, and build tools all run inside the container rather than on your host. Editors without dev container support, such as plain Vim, are not part of this workflow.
>
> Claude Code runs inside the container, so it sees the same files, dependencies, and tools as the rest of your project's toolchain. In VS Code you can either use the [Claude Code extension panel](/docs/en/vs-code) or run `claude` in the integrated terminal; both run inside the container and share the same `~/.claude` configuration.

## Add Claude Code to your dev container

Claude Code installs into any dev container through the [Claude Code Dev Container Feature](https://github.com/anthropics/devcontainer-features/tree/main/src/claude-code).

The feature and the settings on this page work with any tool that supports the Dev Containers spec, such as VS Code, GitHub Codespaces, or JetBrains IDEs. The steps below use VS Code as an example.

When you open the container in VS Code or Codespaces, the feature also adds the Claude Code VS Code extension; other editors ignore that part.

> [!TIP]
>
> New to dev containers? The [VS Code Dev Containers tutorial](https://code.visualstudio.com/docs/devcontainers/tutorial) walks through installing Docker, the extension, and opening your first container. For a fuller hardened example with a firewall and persistent volumes, see [Try the reference container](#try-the-reference-container).

**1. Create or update devcontainer.json**

Save the following as `.devcontainer/devcontainer.json` in your repository, or add the `features` block to your existing file.

The version tag at the end of the feature ID, such as `:1.0`, pins the feature's install script, not the Claude Code release. The feature installs the latest Claude Code, and Claude Code auto-updates itself inside the container by default.

To pin the CLI version or disable auto-update, see [Enforce organization policy](#enforce-organization-policy).

```json .devcontainer/devcontainer.json theme={null}
{
  "image": "mcr.microsoft.com/devcontainers/base:ubuntu",
  "features": {
    "ghcr.io/anthropics/devcontainer-features/claude-code:1.0": {}
  }
}
```

Change the `image` value to your project's base image, or remove the line if your existing file uses a Dockerfile.

The Claude Code feature installs Node.js itself when the base image doesn't provide it. If that install fails and the build stops with `Failed to install Node.js and npm`, add `"ghcr.io/devcontainers/features/node:1": {}` to the `features` block, above the Claude Code entry, and rebuild.
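
A minimal sketch of that workaround, assuming the same Ubuntu base image as the earlier example, looks like this. `devcontainer.json` accepts `//` comments.

```json .devcontainer/devcontainer.json theme={null}
{
  // Assumption: same base image as the earlier example; substitute your own.
  "image": "mcr.microsoft.com/devcontainers/base:ubuntu",
  "features": {
    // Node.js feature, listed above the Claude Code feature.
    "ghcr.io/devcontainers/features/node:1": {},
    "ghcr.io/anthropics/devcontainer-features/claude-code:1.0": {}
  }
}
```

If the features still install in the wrong order, the Dev Containers spec provides an `overrideFeatureInstallOrder` property for setting the order explicitly.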

**2. Rebuild the container**

Open the VS Code Command Palette with `Cmd+Shift+P` on Mac or `Ctrl+Shift+P` on Windows and Linux, and run **Dev Containers: Rebuild Container**.

For other tools, follow that tool's rebuild action: see [rebuilding in GitHub Codespaces](https://docs.github.com/en/codespaces/developing-in-a-codespace/rebuilding-the-container-in-a-codespace), the [Dev Containers CLI](https://github.com/devcontainers/cli), or your IDE's dev container documentation.

**3. Sign in to Claude Code**

Open a terminal in the rebuilt container and run `claude`, then follow the authentication prompt.

What you see at the authentication prompt depends on your provider:

* **Anthropic**: sign in through a browser with your Claude or Anthropic Console account
* **[Amazon Bedrock, Google Cloud's Agent Platform, or Microsoft Foundry](/docs/en/third-party-integrations)**: Claude Code uses your cloud provider credentials

For cloud providers, pass credentials into the container as environment variables through `containerEnv`, a Codespaces secret, or your cloud's workload identity rather than mounting credential files from the host. See [Amazon Bedrock](/docs/en/amazon-bedrock), [Google Cloud's Agent Platform](/docs/en/google-vertex-ai), or [Microsoft Foundry](/docs/en/microsoft-foundry) for the credential chain Claude Code reads.
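
As one possible setup, the sketch below forwards short-lived AWS credentials from the host shell with the spec's `${localEnv:NAME}` substitution. It assumes Amazon Bedrock, a `CLAUDE_CODE_USE_BEDROCK` switch, and the `us-east-1` region; check the Bedrock page for the variables your setup needs.

```json devcontainer.json theme={null}
"containerEnv": {
  // Assumption: this variable selects Amazon Bedrock as the provider.
  "CLAUDE_CODE_USE_BEDROCK": "1",
  // Assumption: example region; use the one your account targets.
  "AWS_REGION": "us-east-1",
  // Copied from the host environment instead of mounting a credentials file.
  "AWS_ACCESS_KEY_ID": "${localEnv:AWS_ACCESS_KEY_ID}",
  "AWS_SECRET_ACCESS_KEY": "${localEnv:AWS_SECRET_ACCESS_KEY}",
  "AWS_SESSION_TOKEN": "${localEnv:AWS_SESSION_TOKEN}"
}
```

Values in `containerEnv` are fixed when the container is created, so expired credentials need a rebuild to refresh.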

See [Choose your API provider](/docs/en/admin-setup#choose-your-api-provider) to decide which path fits your organization.

> [!NOTE]
>
> For the Anthropic sign-in: if no browser opens, or the browser signs you in and then shows a `localhost` connection error, use the login URL shown above the terminal's paste prompt. Copy it into your browser, sign in there, then paste the code the browser shows into that prompt. If pasting does nothing, see [OAuth login fails in WSL2, SSH, or containers](/docs/en/troubleshoot-install#oauth-login-fails-in-wsl2-ssh-or-containers).

## Persist authentication and settings across rebuilds

By default, the container's home directory is discarded on rebuild, so engineers must sign in again each time. Claude Code stores its authentication token, user settings, and session history under the [`~/.claude`](/docs/en/claude-directory) directory. It stores your account details, personal MCP servers, and per-project trust in a separate file outside that directory: [`~/.claude.json`](/docs/en/settings-reference#global-config-settings).

To keep the directory and the file, mount a named volume at `~/.claude` and set [`CLAUDE_CONFIG_DIR`](/docs/en/env-vars) to the same path so Claude Code writes `.claude.json` inside the volume. The following example mounts the volume and sets `CLAUDE_CONFIG_DIR` for a container whose `remoteUser` is `node`:

```json devcontainer.json theme={null}
"mounts": [
  "source=claude-code-config,target=/home/node/.claude,type=volume"
],
"containerEnv": {
  "CLAUDE_CONFIG_DIR": "/home/node/.claude"
}
```

Replace `/home/node` with the home directory of your container's `remoteUser`. If you already set `containerEnv`, for example in [Enforce organization policy](#enforce-organization-policy), add `CLAUDE_CONFIG_DIR` to that object rather than adding a second one.
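
The following sketch applies both adjustments in a complete file. It assumes the Ubuntu base image's non-root `vscode` user with passwordless `sudo`, and an existing `DISABLE_AUTOUPDATER` entry. The `postCreateCommand` is an addition for illustration, not part of the required setup.

```json .devcontainer/devcontainer.json theme={null}
{
  "image": "mcr.microsoft.com/devcontainers/base:ubuntu",
  "features": {
    "ghcr.io/anthropics/devcontainer-features/claude-code:1.0": {}
  },
  // Assumption: the image provides a non-root user named "vscode".
  "remoteUser": "vscode",
  "mounts": [
    "source=claude-code-config,target=/home/vscode/.claude,type=volume"
  ],
  // One containerEnv object holds every variable.
  "containerEnv": {
    "CLAUDE_CONFIG_DIR": "/home/vscode/.claude",
    "DISABLE_AUTOUPDATER": "1"
  },
  // Assumption: passwordless sudo is available. Gives the user ownership of the volume.
  "postCreateCommand": "sudo chown -R vscode:vscode /home/vscode/.claude"
}
```

The ownership step matters when the mount path does not already exist in the image: Docker then typically creates it owned by root, and a non-root user cannot write to it.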

> [!NOTE]
>
> If Claude Code repeats first-launch setup after each rebuild despite the mounted volume, check that `containerEnv` in `devcontainer.json` sets `CLAUDE_CONFIG_DIR` to the volume's mount path. Without `CLAUDE_CONFIG_DIR`, `~/.claude.json` stays in the home directory and is discarded on rebuild, along with its record that you completed setup.

To isolate state per project rather than sharing one volume across all repositories, include the `${devcontainerId}` variable in the source name. The [reference configuration](https://github.com/anthropics/claude-code/blob/main/.devcontainer/devcontainer.json) uses `source=claude-code-config-${devcontainerId}` for this purpose.
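
A minimal sketch of the per-project variant, assuming `remoteUser` is `node`, changes only the volume name:

```json devcontainer.json theme={null}
"mounts": [
  // ${devcontainerId} is unique to this dev container and stable across rebuilds.
  // Assumption: the remote user's home directory is /home/node.
  "source=claude-code-config-${devcontainerId},target=/home/node/.claude,type=volume"
],
"containerEnv": {
  "CLAUDE_CONFIG_DIR": "/home/node/.claude"
}
```

The trade-off is one sign-in per project instead of one sign-in shared by every repository.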

In GitHub Codespaces, `~/.claude` persists when you stop and start a codespace but is cleared when you rebuild the container, so the configuration above applies there too.

To carry authentication across codespaces, store `ANTHROPIC_API_KEY` or a `CLAUDE_CODE_OAUTH_TOKEN` from [`claude setup-token`](/docs/en/authentication#generate-a-long-lived-token) as a [Codespaces secret](https://docs.github.com/en/codespaces/managing-your-codespaces/managing-your-account-specific-secrets-for-github-codespaces). Codespaces exposes secrets as environment variables inside the container automatically.
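
To prompt engineers for the secret, you can list it as a recommended secret. This sketch assumes Codespaces reads the `secrets` property of `devcontainer.json`; the description text is illustrative. The file names the secret but never contains its value.

```json devcontainer.json theme={null}
// Assumption: Codespaces shows these as recommended secrets when creating a codespace.
"secrets": {
  "CLAUDE_CODE_OAUTH_TOKEN": {
    // Illustrative wording; the token itself stays in the engineer's Codespaces secrets.
    "description": "Long-lived token generated with `claude setup-token`."
  }
}
```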

## Enforce organization policy

A dev container is a convenient place to apply organization policy, because the same image and configuration run on every engineer's machine.

Claude Code reads `/etc/claude-code/managed-settings.json` on Linux and applies it at the highest precedence in the [settings hierarchy](/docs/en/settings#settings-precedence). Copy the file into place from your Dockerfile:

```dockerfile Dockerfile theme={null}
RUN mkdir -p /etc/claude-code
COPY managed-settings.json /etc/claude-code/managed-settings.json
```

Because the Dockerfile lives in the repository, anyone with write access can change or remove this step. To keep policy out of the repository, deliver managed settings through [server-managed settings](/docs/en/server-managed-settings) instead. See [managed settings files](/docs/en/managed-settings#delivery-mechanisms) for the available keys and the other delivery paths.
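
For illustration, the `managed-settings.json` that the Dockerfile copies might deny reads of sensitive files. The `permissions.deny` rule syntax and both paths (`./.env` and `./secrets/**`) are assumptions here; confirm them against the settings reference. The sketch has no comments because it assumes the file is parsed as plain JSON.

```json managed-settings.json theme={null}
{
  "permissions": {
    "deny": [
      "Read(./.env)",
      "Read(./secrets/**)"
    ]
  }
}
```

The `COPY` source path is relative to the Docker build context, so place the file there.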

To set [environment variables](/docs/en/env-vars) that apply to every Claude Code session in the container, add them to `containerEnv` in your `devcontainer.json`. The following example opts out of telemetry and error reporting and prevents Claude Code from auto-updating after install:

```json devcontainer.json theme={null}
"containerEnv": {
  "CLAUDE_CODE_DISABLE_NONESSENTIAL_TRAFFIC": "1",
  "DISABLE_AUTOUPDATER": "1"
}
```

`CLAUDE_CODE_DISABLE_NONESSENTIAL_TRAFFIC` also disables the feature-flag evaluation that [Remote Control](/docs/en/remote-control#requirements) and the other [features that need feature-flag fetching](/docs/en/env-vars#features-that-need-feature-flag-fetching) depend on, so sessions in the container can't use them.

The Dev Container Feature always installs the latest Claude Code release. To pin a specific Claude Code version for reproducible builds, install it from your Dockerfile with `npm install -g @anthropic-ai/claude-code@X.Y.Z` instead of using the feature, and set `DISABLE_AUTOUPDATER` to `1` in `containerEnv`.
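
The `devcontainer.json` side of a pinned setup could look like this sketch. It assumes a `Dockerfile` in the same `.devcontainer/` directory that provides Node.js and runs the `npm install -g` command above.

```json .devcontainer/devcontainer.json theme={null}
{
  // Assumption: this Dockerfile installs the pinned Claude Code version with npm.
  "build": {
    "dockerfile": "Dockerfile"
  },
  // No Claude Code entry under "features", because the feature installs the latest release.
  "containerEnv": {
    // Keeps the pinned version from updating itself after install.
    "DISABLE_AUTOUPDATER": "1"
  }
}
```

After a rebuild, run `claude --version` in the container to confirm the pinned release is the one on the path.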

For the full list of policy controls, including permission rules, tool restrictions, and MCP server allowlists, see [Set up Claude Code for your organization](/docs/en/admin-setup).

To make [MCP servers](/docs/en/mcp) available inside the container, define them at [project scope](/docs/en/mcp#mcp-installation-scopes) in a `.mcp.json` file at the repository root so they are checked in alongside your dev container configuration. Install any binaries that local stdio servers depend on in your Dockerfile, and add remote server domains to your network allowlist.
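
A sketch of such a file with one local and one remote server follows. The server names, the `example-mcp-server` binary, and the `mcp.example.com` URL are hypothetical, and the key layout is an assumption to check against the MCP page. The sketch has no comments because it assumes the file is parsed as plain JSON.

```json .mcp.json theme={null}
{
  "mcpServers": {
    "example-local": {
      "type": "stdio",
      "command": "example-mcp-server",
      "args": []
    },
    "example-remote": {
      "type": "http",
      "url": "https://mcp.example.com/mcp"
    }
  }
}
```

Here the Dockerfile would need to install `example-mcp-server`, and the network allowlist would need `mcp.example.com`.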

## Restrict network egress

You can limit the container's outbound traffic to only the domains Claude Code needs. See [Network access requirements](/docs/en/network-config#network-access-requirements) for the inference and authentication domains, and [Telemetry services](/docs/en/data-usage#telemetry-services) for the optional telemetry and error reporting connections and how to disable them.

The reference container includes an [`init-firewall.sh`](https://github.com/anthropics/claude-code/blob/main/.devcontainer/init-firewall.sh) script that limits outbound traffic to an allowlist of destinations defined in the script. Running a firewall inside a container requires extra permissions, so the reference adds the `NET_ADMIN` and `NET_RAW` capabilities through `runArgs`. The firewall script and these capabilities are not required for Claude Code itself: you can leave them out and rely on your own network controls instead.
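
If you do adopt the script, the wiring might look like this sketch. It assumes your Dockerfile copies the script to `/usr/local/bin/init-firewall.sh`, makes it executable, and lets the remote user run it through `sudo` without a password.

```json devcontainer.json theme={null}
// Grant the capabilities needed to manage firewall rules inside the container.
"runArgs": ["--cap-add=NET_ADMIN", "--cap-add=NET_RAW"],
// Assumption: the script lives at this path and is allowed in sudoers.
"postStartCommand": "sudo /usr/local/bin/init-firewall.sh",
// Ask the tool to wait for the firewall step before connecting.
"waitFor": "postStartCommand"
```

`postStartCommand` runs on every container start, which suits firewall rules that do not survive a restart. Scope the `sudo` rule to this one script: a user with unrestricted `sudo` could remove the rules.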

## Run without permission prompts

When the container runs Claude Code as a non-root user, you can pass `--dangerously-skip-permissions` for unattended operation, with command execution confined to the container. The CLI rejects this flag when launched as root, so confirm `remoteUser` is set to a non-root account.
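
A minimal sketch of that setting, assuming the image already contains a non-root account named `vscode`:

```json devcontainer.json theme={null}
// Assumption: "vscode" exists in the image. Terminals and tools run as this user.
"remoteUser": "vscode"
```

To check, run `id -u` in the container terminal; any value other than `0` means the session is not running as root.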

Skipping permission prompts removes your opportunity to review tool calls before they run. Claude can still modify any file in the bind-mounted workspace, which appears directly on your host, and reach anything the container's network policy allows. Pair this flag with the [network egress restrictions](#restrict-network-egress) above to limit what a bypassed session can reach.

If you want fewer prompts without disabling safety checks, consider [auto mode](/docs/en/permission-modes#eliminate-prompts-with-auto-mode) instead, which uses a classifier to review actions before they run. To prevent engineers from using `--dangerously-skip-permissions` at all, set `permissions.disableBypassPermissionsMode` to `"disable"` in [managed settings](/docs/en/settings-reference#permission-settings).
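
In a file-based setup, that key nests under `permissions`. This minimal sketch assumes no other managed settings are present; if the file already has a `permissions` object, add the key to it.

```json managed-settings.json theme={null}
{
  "permissions": {
    "disableBypassPermissionsMode": "disable"
  }
}
```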

## Try the reference container

The [`anthropics/claude-code`](https://github.com/anthropics/claude-code/tree/main/.devcontainer) repository includes an example dev container that combines the CLI, the egress firewall, persistent volumes, and a Zsh-based shell. It is provided as a working example rather than a maintained base image; use it to see how the pieces fit together before applying them to your own configuration.

To run Claude Code in the reference container, follow these steps:

1. Install VS Code and the [Dev Containers extension](https://marketplace.visualstudio.com/items?itemName=ms-vscode-remote.remote-containers).
2. Clone the [Claude Code repository](https://github.com/anthropics/claude-code) and open it in VS Code.
3. When prompted, click **Reopen in Container**, or run **Dev Containers: Reopen in Container** from the Command Palette.
4. Once the container finishes building, open a terminal with `` Ctrl+` `` and run `claude` to sign in and start your first session.

To use this configuration with your own project, copy the `.devcontainer/` directory into your repository and adjust the Dockerfile for your toolchain, or return to [Add Claude Code to your dev container](#add-claude-code-to-your-dev-container) to add only the feature to a setup you already have.

The reference configuration consists of three files. None of them are required when you add Claude Code to your own dev container through the feature, but they show one way to combine the pieces.

| File | Purpose |
| - | - |
| [`devcontainer.json`](https://github.com/anthropics/claude-code/blob/main/.devcontainer/devcontainer.json) | Volume mounts, `runArgs` capabilities, VS Code extensions, and `containerEnv` |
| [`Dockerfile`](https://github.com/anthropics/claude-code/blob/main/.devcontainer/Dockerfile) | Base image, development tools, and the Claude Code install |
| [`init-firewall.sh`](https://github.com/anthropics/claude-code/blob/main/.devcontainer/init-firewall.sh) | Limits outbound network traffic to an allowlist of destinations defined in the script |

## Next steps

Once Claude Code is running in your dev container, the pages below cover the rest of an organization rollout: choosing an authentication path, delivering managed policy outside the repository, monitoring usage, and understanding what Claude Code stores and sends.

* [Set up Claude Code for your organization](/docs/en/admin-setup): choose an authentication provider, decide how policy reaches devices, and plan the rollout
* [Server-managed settings](/docs/en/server-managed-settings): deliver managed policy from the claude.ai admin console, outside the repository
* [Monitor usage and audit activity](/docs/en/monitoring-usage): export OpenTelemetry metrics and review what your team is running
* [Network access requirements](/docs/en/network-config#network-access-requirements): the full domain allowlist for proxies and firewalls
* [Telemetry services and opt-out](/docs/en/data-usage#telemetry-services): what Claude Code sends by default and the environment variables that disable it
* [Explore the `.claude` directory](/docs/en/claude-directory): what the volume mount holds, including credentials, settings, and session history
* [Sandbox environments](/docs/en/sandbox-environments): compare dev containers with the built-in Bash sandbox, custom containers, and VMs
* [Security model](/docs/en/security): how Claude Code's permission system, sandboxing, and prompt-injection protections fit together
* [Permission modes](/docs/en/permission-modes): the full range from plan mode to auto mode to bypass, and when to use each