# Feature availability
Source: https://code.claude.com/docs/en/feature-availability

Compare which Claude Code features work on each Anthropic subscription plan, the Anthropic Console, and cloud providers such as Amazon Bedrock and Google Cloud.

The Claude Code CLI works on every provider. For setup instructions per provider, see the [Enterprise deployment overview](/docs/en/third-party-integrations). To skip straight to what is missing on your provider, see the [summary by provider](#summary-by-provider) tabs.

In the tables below, ✓ means available, ✗ means not available, and "See note" links to a footnote for partial support. A qualifier after ✓ narrows availability to that subset. "Admin-enabled" means the feature is off until an organization admin turns it on, and "Owner-enabled" means it is off until an organization owner turns it on.

## Availability by model provider

How you authenticate determines which features Claude Code can reach. For a single list of what is missing on your provider, see the [summary by provider](#summary-by-provider) tabs. To find your column in the tables, match your authentication method to one of these:

* **Claude subscription**: you sign in with a claude.ai account on the Pro, Max, Ultra, Team, or Enterprise plan
* **Anthropic Console**: you authenticate with an Anthropic API key or by [signing in to a Console account without one](/docs/en/authentication#sign-in-without-an-api-key)
* **Amazon Bedrock**: you use Claude models from the Amazon Bedrock model catalog and set `CLAUDE_CODE_USE_BEDROCK`. The [Mantle endpoint](/docs/en/amazon-bedrock#use-the-mantle-endpoint) (`CLAUDE_CODE_USE_MANTLE`) is covered by this column
* **Claude Platform on AWS**: you bought Claude through AWS Marketplace but call the Anthropic API, and set `CLAUDE_CODE_USE_ANTHROPIC_AWS`
* **Google Cloud (Anthropic managed)**: you use [Claude Models on Google Cloud (Anthropic managed)](/docs/en/claude-models-on-google-cloud-anthropic-managed) and set `CLAUDE_CODE_USE_ANTHROPIC_GOOGLE_CLOUD`. You reach the Anthropic-operated Claude API through your Google Cloud project. To tell the two Google Cloud offerings apart, see [Which offering are you using?](https://platform.claude.com/docs/en/build-with-claude/claude-models-on-google-cloud/overview#which-offering-are-you-using)
* **Google Cloud (Google managed)**: Google-operated as part of Google Cloud's Agent Platform, formerly Vertex AI; you set `CLAUDE_CODE_USE_VERTEX` and use Claude Models on Google Cloud (Google managed)
* **Microsoft Foundry**: Anthropic-operated; you set `CLAUDE_CODE_USE_FOUNDRY`
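
The list above maps environment variables to table columns, so you can check a shell or CI environment against it. This is a minimal sketch, not Claude Code's own detection logic. The variable names come from the list; the `candidate_columns` helper is hypothetical, and it counts a variable as set when its value is `1` and reads only the variables that are visible in the process environment.

```python
import os
from collections.abc import Mapping

# Variable names and column labels come from the provider list.
PROVIDER_FLAGS = [
    ("CLAUDE_CODE_USE_BEDROCK", "Amazon Bedrock"),
    ("CLAUDE_CODE_USE_MANTLE", "Amazon Bedrock"),  # Mantle shares the Bedrock column
    ("CLAUDE_CODE_USE_ANTHROPIC_AWS", "Claude Platform on AWS"),
    ("CLAUDE_CODE_USE_ANTHROPIC_GOOGLE_CLOUD", "Google Cloud (Anthropic managed)"),
    ("CLAUDE_CODE_USE_VERTEX", "Google Cloud (Google managed)"),
    ("CLAUDE_CODE_USE_FOUNDRY", "Microsoft Foundry"),
]


def candidate_columns(env: Mapping[str, str]) -> list[str]:
    """Hypothetical helper: list the table columns an environment points to."""
    columns: list[str] = []
    for name, column in PROVIDER_FLAGS:
        # A provider variable counts as "set" when its value is 1.
        if env.get(name) == "1" and column not in columns:
            columns.append(column)
    # With no provider flag, the column depends on how you signed in.
    return columns or ["Claude subscription", "Anthropic Console"]


if __name__ == "__main__":
    print(candidate_columns(os.environ))
```

The helper returns every match instead of picking one, because this page doesn't say which variable takes precedence when several are set.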

### Features available on every provider

These work on every provider:

* [CLI](/docs/en/quickstart) and [Agent SDK](/docs/en/agent-sdk/overview)
* [VS Code](/docs/en/vs-code) and [JetBrains](/docs/en/jetbrains) extensions
* [Subagents](/docs/en/sub-agents), [hooks](/docs/en/hooks-guide), [commands](/docs/en/commands), and [skills](/docs/en/skills)
* [CLAUDE.md memory](/docs/en/memory), [plugins](/docs/en/plugins/overview), and [MCP servers](/docs/en/mcp)
* [Checkpoints](/docs/en/checkpointing), [sandboxing](/docs/en/sandboxing), and [Workflows](/docs/en/workflows)
* [OpenTelemetry metrics](/docs/en/monitoring-usage) and the [managed settings file](/docs/en/managed-settings#delivery-mechanisms)

Some of these features behave differently depending on the provider:

* **MCP servers**: [connectors from claude.ai](/docs/en/mcp#use-mcp-servers-from-claude-ai) load only when your claude.ai subscription is the active authentication method. [Tool search](/docs/en/mcp#configure-tool-search) isn't supported on Microsoft Foundry [deployments hosted on Azure](https://platform.claude.com/docs/en/build-with-claude/claude-in-microsoft-foundry#hosting-options). On Google Cloud (Google managed), tool search isn't supported on models earlier than Claude Opus 4.5, Claude Sonnet 4.5, and Claude Haiku 4.5
* **Subagents**: when the parent conversation runs Fable, the built-in [Explore subagent](/docs/en/sub-agents#built-in-subagents) runs on Opus with a Claude subscription, an Anthropic Console account, or an [LLM gateway](/docs/en/llm-gateway) reached through `ANTHROPIC_BASE_URL`. On other providers, including Claude Platform on AWS, it runs on Fable
* **[Commands](/docs/en/commands#all-commands)**:
  * `/design-sync` and `/import`, including its `claude import` subcommand form, are unavailable on cloud providers and through a [Claude apps gateway](/docs/en/claude-apps-gateway#availability-and-limitations)
  * `/voice` requires a claude.ai account
  * `/list-agents` and its alias `/peers` are available only in sessions where [cross-session messaging is enabled](/docs/en/cross-session-messaging#availability)
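
The Explore subagent and tool search differences above are conditional rules, which can be easier to check when written out. This sketch restates only those two rules. The function names and the short connection and provider labels are hypothetical, and it assumes a model version can be compared as a `(major, minor)` pair.

```python
# Hypothetical labels for the connections where Explore runs on Opus.
OPUS_EXPLORE_CONNECTIONS = {"subscription", "console", "base_url_gateway"}


def explore_model_for_fable_parent(connection: str) -> str:
    """Model the Explore subagent uses when the parent conversation runs Fable."""
    return "Opus" if connection in OPUS_EXPLORE_CONNECTIONS else "Fable"


def tool_search_restricted(
    provider: str, model_version: tuple[int, int], azure_hosted: bool = False
) -> bool:
    """True if one of the two tool search restrictions listed above applies."""
    if provider == "foundry":
        return azure_hosted  # deployments hosted on Azure are unsupported
    if provider == "google_managed":
        # Assumption: Opus, Sonnet, and Haiku versions compare as (major, minor).
        return model_version < (4, 5)
    return False


print(explore_model_for_fable_parent("aws_platform"))    # Fable
print(tool_search_restricted("google_managed", (4, 0)))  # True
```

A `False` result means only that neither listed restriction applies; it doesn't confirm that tool search is turned on.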

### Features that require a Claude subscription

These require signing in with a claude.ai account and are not reachable with an Anthropic Console API key or from a third-party provider:

* [Cloud sessions](/docs/en/claude-code-on-the-web) and Claude Code on mobile
* [Claude Code Desktop](/docs/en/desktop)
* [Cloud scheduled tasks](/docs/en/routines) (`/schedule`)
* [Ultrareview](/docs/en/ultrareview)
* [Code Review](/docs/en/code-review): Team and Enterprise plans
* [PR Steward](/docs/en/pr-steward): Team and Enterprise plans
* [Claude Approvals](/docs/en/approvals): Team and Enterprise plans
* [Remote Control](/docs/en/remote-control)
* [MCP events](/docs/en/mcp#mcp-events)
* [Chrome extension](/docs/en/chrome)
* [Computer use](/docs/en/computer-use)
* [Artifacts](/docs/en/artifacts): Pro, Max, Ultra, Team, and Enterprise plans
* [Voice dictation](/docs/en/voice-dictation)
* The [`/access` command](/docs/en/commands#all-commands)
* The [`/eval-builder` command](/docs/en/eval-builder)

Desktop is the partial exception: [gateway routing can be configured in the app or by an administrator](/docs/en/llm-gateway-connect#desktop-app). [Claude Desktop on 3P](https://claude.com/docs/third-party/claude-desktop/overview) also runs the Code tab on [its supported cloud providers](https://claude.com/docs/third-party/claude-desktop/configuration#inferenceprovider), on a self-hosted LLM gateway, or on the [Claude API](https://claude.com/docs/third-party/claude-desktop/claude-api) with an Anthropic Console API key. For per-plan availability of these features, see [Availability by subscription plan](#availability-by-subscription-plan).

### CLI capabilities that vary by provider

These features work in the local CLI but depend on a server-side capability that not every provider exposes.

<table>
  <thead>
    <tr>
      <th>Feature</th>
      <th>Claude subscription</th>
      <th>Anthropic Console</th>
      <th>Amazon Bedrock</th>
      <th>Claude Platform on AWS</th>
      <th>Google Cloud (Anthropic managed)</th>
      <th>Google Cloud (Google managed)</th>
      <th>Microsoft Foundry</th>
    </tr>
  </thead>

  <tbody>
    <tr>
      <td>[Web search](/docs/en/tools-reference#websearch-tool-behavior)</td>
      <td>✓</td>
      <td>✓</td>
      <td>✗</td>
      <td>✓</td>
      <td>✓</td>
      <td>See note <sup>[1](#fn1)</sup></td>
      <td>✓</td>
    </tr>

    <tr>
      <td>[Fast mode](/docs/en/fast-mode)</td>
      <td>✓ ([Owner-enabled](/docs/en/fast-mode#enable-fast-mode-for-your-organization) on Team and Enterprise)</td>
      <td>✓ (Opus 5 needs provisioning)</td>
      <td>✗</td>
      <td>✗</td>
      <td>✓ ([With conditions](/docs/en/fast-mode#use-fast-mode-on-claude-models-on-google-cloud-anthropic-managed))</td>
      <td>✓ ([With conditions](/docs/en/fast-mode#use-fast-mode-on-agent-platform))</td>
      <td>✗</td>
    </tr>

    <tr>
      <td>[Auto mode](/docs/en/auto-mode-config)</td>
      <td>✓</td>
      <td>✓</td>
      <td>✓ <sup>[2](#fn2)</sup></td>
      <td>✓</td>
      <td>✓</td>
      <td>✓ <sup>[2](#fn2)</sup></td>
      <td>✓ <sup>[2](#fn2)</sup></td>
    </tr>

    <tr>
      <td>[Advisor](/docs/en/advisor) (deprecated): turns off starting in January 2027</td>
      <td>✓</td>
      <td>✓</td>
      <td>✗</td>
      <td>✓ (Claude Code v2.1.300 or later)</td>
      <td>✓ (Claude Code v2.1.300 or later)</td>
      <td>✗</td>
      <td>✗</td>
    </tr>

    <tr>
      <td>[Code Mode](/docs/en/code-mode)</td>
      <td>✓ (experimental, [requirements apply](/docs/en/code-mode#requirements))</td>
      <td>✓ (experimental, [requirements apply](/docs/en/code-mode#requirements))</td>
      <td>✓ (experimental, [requirements apply](/docs/en/code-mode#requirements))</td>
      <td>✓ (experimental, [requirements apply](/docs/en/code-mode#requirements))</td>
      <td>✓ (experimental, [requirements apply](/docs/en/code-mode#requirements))</td>
      <td>✓ (experimental, [requirements apply](/docs/en/code-mode#requirements))</td>
      <td>✓ (experimental, [requirements apply](/docs/en/code-mode#requirements))</td>
    </tr>

    <tr>
      <td>[Cross-session messaging](/docs/en/cross-session-messaging)</td>
      <td>✓ <sup>[5](#fn5)</sup></td>
      <td>✓ (same machine) <sup>[5](#fn5)</sup></td>
      <td>✓ (same machine) <sup>[5](#fn5)</sup></td>
      <td>✓ (same machine) <sup>[5](#fn5)</sup></td>
      <td>✓ (same machine) <sup>[5](#fn5)</sup></td>
      <td>✓ (same machine) <sup>[5](#fn5)</sup></td>
      <td>✓ (same machine) <sup>[5](#fn5)</sup></td>
    </tr>

    <tr>
      <td>[Channels](/docs/en/channels)</td>
      <td>✓</td>
      <td>✓</td>
      <td>✗</td>
      <td>✗</td>
      <td>✗</td>
      <td>✗</td>
      <td>✗</td>
    </tr>

    <tr>
      <td>[GitHub Actions](/docs/en/github-actions)</td>
      <td>✓</td>
      <td>✓</td>
      <td>✓</td>
      <td>✗</td>
      <td>✗</td>
      <td>✓</td>
      <td>✓</td>
    </tr>

    <tr>
      <td>[GitLab CI/CD](/docs/en/gitlab-ci-cd)</td>
      <td>✓</td>
      <td>✓</td>
      <td>✓</td>
      <td>✓</td>
      <td>✓</td>
      <td>✓</td>
      <td>✓</td>
    </tr>
  </tbody>
</table>
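
If you need several of these capabilities at once, rule out every provider that has a ✗ in any row you depend on. The sketch below copies the ✗ cells from the table above into a lookup. The `providers_without_gaps` helper is hypothetical, and it assumes that conditional cells (notes, version requirements, provisioning) count as available.

```python
PROVIDERS = [
    "Claude subscription",
    "Anthropic Console",
    "Amazon Bedrock",
    "Claude Platform on AWS",
    "Google Cloud (Anthropic managed)",
    "Google Cloud (Google managed)",
    "Microsoft Foundry",
]
_, _, BEDROCK, AWS, GC_ANTHROPIC, GC_GOOGLE, FOUNDRY = PROVIDERS

# Providers marked unavailable in each row of the table.
# Assumption: conditional cells are treated as available.
UNAVAILABLE = {
    "Web search": {BEDROCK},
    "Fast mode": {BEDROCK, AWS, FOUNDRY},
    "Auto mode": set(),
    "Advisor": {BEDROCK, GC_GOOGLE, FOUNDRY},
    "Code Mode": set(),
    "Cross-session messaging": set(),
    "Channels": {BEDROCK, AWS, GC_ANTHROPIC, GC_GOOGLE, FOUNDRY},
    "GitHub Actions": {AWS, GC_ANTHROPIC},
    "GitLab CI/CD": set(),
}


def providers_without_gaps(required: list[str]) -> list[str]:
    """Hypothetical helper: providers not marked unavailable for any required feature."""
    blocked = set().union(*(UNAVAILABLE[feature] for feature in required))
    return [provider for provider in PROVIDERS if provider not in blocked]


print(providers_without_gaps(["Web search", "GitHub Actions"]))
```

Check the qualifiers and footnotes for each provider the helper returns, because a conditional cell can still exclude your model or Claude Code version.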

### Admin and analytics

Organization-level controls and usage visibility.

<table>
  <thead>
    <tr>
      <th>Feature</th>
      <th>Claude subscription</th>
      <th>Anthropic Console</th>
      <th>Amazon Bedrock</th>
      <th>Claude Platform on AWS</th>
      <th>Google Cloud (Anthropic managed)</th>
      <th>Google Cloud (Google managed)</th>
      <th>Microsoft Foundry</th>
    </tr>
  </thead>

  <tbody>
    <tr>
      <td>[Analytics dashboard and API](/docs/en/analytics)</td>
      <td>✓ (dashboard: Team and Enterprise; API: Enterprise)</td>
      <td>✓ <sup>[4](#fn4)</sup></td>
      <td>✗</td>
      <td>✗</td>
      <td>✗</td>
      <td>✗</td>
      <td>✗</td>
    </tr>

    <tr>
      <td>[Server-managed settings](/docs/en/server-managed-settings)</td>
      <td>✓ (Team and Enterprise)</td>
      <td>See [Platform availability](/docs/en/server-managed-settings#platform-availability)</td>
      <td>✗</td>
      <td>✗</td>
      <td>✗</td>
      <td>✗</td>
      <td>✗</td>
    </tr>

    <tr>
      <td>[Zero Data Retention](/docs/en/zero-data-retention)</td>
      <td>✓ (qualified Enterprise accounts)</td>
      <td>✓ (qualified accounts)</td>
      <td>See note <sup>[3](#fn3)</sup></td>
      <td>✓ (qualified accounts)</td>
      <td>✓ (on request)</td>
      <td>See note <sup>[3](#fn3)</sup></td>
      <td>See note <sup>[3](#fn3)</sup></td>
    </tr>
  </tbody>
</table>

<sup>1</sup> On Google Cloud (Google managed), web search is available for Opus 4, Sonnet 4, Haiku 4.5, and later models.\
<sup>2</sup> On Amazon Bedrock, Google Cloud (Google managed), and Microsoft Foundry, auto mode with Opus 4.6 or Sonnet 4.6 requires Claude Code v2.1.328 or later. With Haiku 5.5, it requires v2.1.293 or later. See [Auto mode on Bedrock, Agent Platform, or Foundry](/docs/en/permission-modes#enable-auto-mode-on-bedrock-agent-platform-or-foundry) for the supported models.\
<sup>3</sup> Subject to your agreement with the cloud provider.\
<sup>4</sup> Dashboard and API only. [Contribution metrics](/docs/en/analytics#enable-contribution-metrics) require a claude.ai Team or Enterprise organization.\
<sup>5</sup> Requires Claude Code v2.1.224 or later on macOS and Linux, including Linux inside WSL 2. On native Windows, requires Claude Code v2.1.234 or later. With API key authentication, messaging is same-machine only. On Amazon Bedrock, Claude Platform on AWS, Google Cloud (Anthropic managed), Google Cloud (Google managed), and Microsoft Foundry, messaging is same-machine only and requires Claude Code v2.1.248 or later. Claude can find your [cloud sessions](/docs/en/claude-code-on-the-web) and your sessions on other machines only from a session that is connected to [Remote Control](/docs/en/remote-control). To connect, you need a claude.ai sign-in and must meet the other [Remote Control requirements](/docs/en/remote-control#requirements). See [Message sessions on other machines](/docs/en/cross-session-messaging#message-sessions-on-other-machines).
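
Footnotes 2 and 5 set minimum Claude Code versions that depend on the provider, operating system, and model. This sketch turns them into version checks. The version numbers come from the footnotes; the helper names and provider labels are hypothetical, and it assumes that when two minimums apply, the higher one wins.

```python
from typing import Optional

Version = tuple[int, ...]

# Hypothetical provider labels.
CLOUD_PROVIDERS = {"bedrock", "aws_platform", "google_anthropic", "google_managed", "foundry"}
AUTO_MODE_GATED = {"bedrock", "google_managed", "foundry"}
AUTO_MODE_MINIMUMS = {
    "Opus 4.6": (2, 1, 328),
    "Sonnet 4.6": (2, 1, 328),
    "Haiku 5.5": (2, 1, 293),
}


def parse_version(text: str) -> Version:
    """Turn a string such as 'v2.1.248' into a tuple of integers."""
    return tuple(int(part) for part in text.lstrip("v").split("."))


def messaging_minimum(provider: str, native_windows: bool) -> Version:
    """Minimum version for cross-session messaging (footnote 5)."""
    os_minimum = (2, 1, 234) if native_windows else (2, 1, 224)
    if provider in CLOUD_PROVIDERS:
        # Assumption: the higher of the OS and provider minimums applies.
        return max(os_minimum, (2, 1, 248))
    return os_minimum


def auto_mode_minimum(provider: str, model: str) -> Optional[Version]:
    """Minimum version footnote 2 lists, or None if it lists none."""
    if provider not in AUTO_MODE_GATED:
        return None
    return AUTO_MODE_MINIMUMS.get(model)


print(parse_version("v2.1.240") >= messaging_minimum("console", True))   # True
print(parse_version("v2.1.240") >= messaging_minimum("bedrock", False))  # False
```

Comparing integer tuples matters here: a plain string comparison would rank `2.1.99` above `2.1.248`.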

> [!NOTE]
>
> If you authenticate through an [LLM gateway](/docs/en/llm-gateway), feature availability matches the underlying provider the gateway forwards to, except for the features Claude Code itself turns off. Whenever `ANTHROPIC_BASE_URL` points at a host other than `api.anthropic.com`, Claude Code turns off features such as [Remote Control](/docs/en/remote-control#requirements), regardless of what the gateway forwards. Some features, such as the [Advisor](/docs/en/advisor#requirements), work only if the gateway forwards requests intact.
>
> To compare the requests Claude Code sends through an Amazon Bedrock- or Agent Platform-format gateway, an `ANTHROPIC_BASE_URL` gateway, and a Claude apps gateway sign-in, see [client behavior by connection method](/docs/en/llm-gateway-protocol#how-the-connection-method-changes-client-behavior).
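
The condition in the note depends on the host in `ANTHROPIC_BASE_URL`, not on the path or the provider behind it. This is a minimal sketch of that check, not Claude Code's implementation. The `uses_non_anthropic_host` helper and the `example.com` URLs are hypothetical, and it assumes the value is a full URL that includes a scheme.

```python
from collections.abc import Mapping
from urllib.parse import urlsplit


def uses_non_anthropic_host(env: Mapping[str, str]) -> bool:
    """Hypothetical helper: True if ANTHROPIC_BASE_URL names another host."""
    base_url = env.get("ANTHROPIC_BASE_URL")
    if not base_url:
        return False  # variable unset or empty
    # Assumption: the value includes a scheme such as https://.
    # urlsplit lowercases the hostname and drops the port.
    return urlsplit(base_url).hostname != "api.anthropic.com"


# Hypothetical gateway URL.
print(uses_non_anthropic_host({"ANTHROPIC_BASE_URL": "https://gateway.example.com"}))  # True
```

Comparing the parsed hostname avoids false matches that a substring check would accept, such as `api.anthropic.com.example.com`.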

### Summary by provider

Each tab lists what is unavailable or partially supported on that provider, with alternatives where one exists. See also the [provider-specific differences](#features-available-on-every-provider). On Amazon Bedrock, Google Cloud (Google managed), Microsoft Foundry, and Claude Platform on AWS, error reporting and telemetry to Anthropic are off by default. See [default behaviors by API provider](/docs/en/data-usage#default-behaviors-by-api-provider) for what traffic still reaches Anthropic and how to opt out.

> [tab] Amazon Bedrock
>
> **Not available:** all [features that require a Claude subscription](#features-that-require-a-claude-subscription), plus [web search](/docs/en/tools-reference#websearch-tool-behavior), [fast mode](/docs/en/fast-mode), [Advisor](/docs/en/advisor), [Channels](/docs/en/channels), the [analytics dashboard](/docs/en/analytics), [server-managed settings](/docs/en/server-managed-settings), and the [`/design-sync` and `/import` commands](/docs/en/commands#all-commands).
>
> **Partial support:**
>
> * [Desktop](/docs/en/desktop): only via [Claude Desktop on 3P](https://claude.com/docs/third-party/claude-desktop/overview)
> * [Auto mode](/docs/en/permission-modes#enable-auto-mode-on-bedrock-agent-platform-or-foundry): Opus 4.6 and Sonnet 4.6 require Claude Code v2.1.328 or later, and Haiku 5.5 requires v2.1.293 or later
> * [Cross-session messaging](/docs/en/cross-session-messaging): between your sessions on this machine only <sup>[5](#fn5)</sup>
> * [Zero Data Retention](/docs/en/zero-data-retention): subject to your AWS agreement
>
> **Alternatives:** for scheduling, use [`/loop`](/docs/en/scheduled-tasks) instead of `/schedule`. For cloud sessions, use [GitHub Actions](/docs/en/github-actions) or [GitLab CI/CD](/docs/en/gitlab-ci-cd). For web lookups, use the [WebFetch tool](/docs/en/tools-reference#webfetch-tool-behavior) with a specific URL.

> [tab] Claude Platform on AWS
>
> **Not available:** all [features that require a Claude subscription](#features-that-require-a-claude-subscription), plus [fast mode](/docs/en/fast-mode), [Channels](/docs/en/channels), [GitHub Actions](/docs/en/github-actions), the [analytics dashboard](/docs/en/analytics), [server-managed settings](/docs/en/server-managed-settings), and the [`/design-sync` and `/import` commands](/docs/en/commands#all-commands).
>
> **Available here, not on Amazon Bedrock:** [web search](/docs/en/tools-reference#websearch-tool-behavior), plus the [Advisor](/docs/en/advisor) in Claude Code v2.1.300 or later.
>
> **Partial support:**
>
> * [Desktop](/docs/en/desktop): via [Claude Desktop on 3P](https://claude.com/docs/third-party/claude-desktop/configuration#inferenceprovider). Requires Claude Desktop v19.9903.0 or later
> * [Cross-session messaging](/docs/en/cross-session-messaging): between your sessions on this machine only <sup>[5](#fn5)</sup>
>
> **Alternatives:** for scheduling, use [`/loop`](/docs/en/scheduled-tasks) instead of `/schedule`. For cloud sessions, use [GitLab CI/CD](/docs/en/gitlab-ci-cd).

> [tab] Google Cloud (Anthropic managed)
>
> **Not available:** all [features that require a Claude subscription](#features-that-require-a-claude-subscription), plus [Channels](/docs/en/channels), [GitHub Actions](/docs/en/github-actions), the [analytics dashboard](/docs/en/analytics), [server-managed settings](/docs/en/server-managed-settings), and the [`/design-sync` and `/import` commands](/docs/en/commands#all-commands).
>
> **Available here, not on Google Cloud (Google managed):** the [Advisor](/docs/en/advisor) in Claude Code v2.1.300 or later.
>
> **Partial support:**
>
> * [Desktop](/docs/en/desktop): via [Claude Desktop on 3P](https://claude.com/docs/third-party/claude-desktop/configuration#inferenceprovider). Requires Claude Desktop v19.9903.0 or later
> * [Fast mode](/docs/en/fast-mode#use-fast-mode-on-claude-models-on-google-cloud-anthropic-managed): Opus 5.5 and later, and Fable 5.2
> * [Cross-session messaging](/docs/en/cross-session-messaging): between your sessions on this machine only <sup>[5](#fn5)</sup>
> * [Zero Data Retention](https://platform.claude.com/docs/en/build-with-claude/claude-models-on-google-cloud/anthropic-managed#data-retention): available on request. Contact your Anthropic account representative
>
> **Alternatives:** for scheduling, use [`/loop`](/docs/en/scheduled-tasks) instead of `/schedule`. For cloud sessions, use [GitLab CI/CD](/docs/en/gitlab-ci-cd).

> [tab] Google Cloud (Google managed)
>
> If you set `CLAUDE_CODE_USE_VERTEX` to use Claude Code with Google Cloud's Agent Platform, you're on this provider.
>
> **Not available:** all [features that require a Claude subscription](#features-that-require-a-claude-subscription), plus [Advisor](/docs/en/advisor), [Channels](/docs/en/channels), the [analytics dashboard](/docs/en/analytics), [server-managed settings](/docs/en/server-managed-settings), and the [`/design-sync` and `/import` commands](/docs/en/commands#all-commands).
>
> **Partial support:**
>
> * [Desktop](/docs/en/desktop): via [Claude Desktop on 3P](https://claude.com/docs/third-party/claude-desktop/overview)
> * [Web search](/docs/en/tools-reference#websearch-tool-behavior): Opus 4, Sonnet 4, Haiku 4.5, and later models
> * [Fast mode](/docs/en/fast-mode#use-fast-mode-on-agent-platform): Opus 5.6 and Fable 5.2 in the global region and the US and EU multi-regions. Requests run at standard speed if Agent Platform refuses fast mode
> * [Auto mode](/docs/en/permission-modes#enable-auto-mode-on-bedrock-agent-platform-or-foundry): Opus 4.6 and Sonnet 4.6 require Claude Code v2.1.328 or later, and Haiku 5.5 requires v2.1.293 or later
> * [Cross-session messaging](/docs/en/cross-session-messaging): between your sessions on this machine only <sup>[5](#fn5)</sup>
> * [Zero Data Retention](/docs/en/zero-data-retention): subject to your Google Cloud agreement
>
> **Alternatives:** for scheduling, use [`/loop`](/docs/en/scheduled-tasks) instead of `/schedule`. For cloud sessions, use [GitHub Actions](/docs/en/github-actions) or [GitLab CI/CD](/docs/en/gitlab-ci-cd).

> [tab] Microsoft Foundry
>
> **Not available:** all [features that require a Claude subscription](#features-that-require-a-claude-subscription), plus [fast mode](/docs/en/fast-mode), [Advisor](/docs/en/advisor), [Channels](/docs/en/channels), the [analytics dashboard](/docs/en/analytics), [server-managed settings](/docs/en/server-managed-settings), and the [`/design-sync` and `/import` commands](/docs/en/commands#all-commands).
>
> **Partial support:**
>
> * [Desktop](/docs/en/desktop): only via [Claude Desktop on 3P](https://claude.com/docs/third-party/claude-desktop/overview)
> * [Auto mode](/docs/en/permission-modes#enable-auto-mode-on-bedrock-agent-platform-or-foundry): Opus 4.6 and Sonnet 4.6 require Claude Code v2.1.328 or later, and Haiku 5.5 requires v2.1.293 or later
> * [Cross-session messaging](/docs/en/cross-session-messaging): between your sessions on this machine only <sup>[5](#fn5)</sup>
> * [Zero Data Retention](/docs/en/zero-data-retention): subject to your Azure agreement
>
> **Alternatives:** for scheduling, use [`/loop`](/docs/en/scheduled-tasks) instead of `/schedule`. For cloud sessions, use [GitHub Actions](/docs/en/github-actions) or [GitLab CI/CD](/docs/en/gitlab-ci-cd).

> [tab] Anthropic Console
>
> **Not available:** all [features that require a Claude subscription](#features-that-require-a-claude-subscription).
>
> Everything in [CLI capabilities that vary by provider](#cli-capabilities-that-vary-by-provider) is available, except that [fast mode](/docs/en/fast-mode) with Claude Opus 5 requires [provisioned access](/docs/en/fast-mode#enable-fast-mode-for-your-organization). [Server-managed settings](/docs/en/server-managed-settings) that you configure in a claude.ai Team or Enterprise organization don't reach a session that authenticates with a Console API key. See [Platform availability](/docs/en/server-managed-settings#platform-availability) for how to cover those sessions.
>
> **Partial support:**
>
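> * [Desktop](/docs/en/desktop): via [Claude Desktop on 3P with the Claude API](https://claude.com/docs/third-party/claude-desktop/claude-api)
> * [Cross-session messaging](/docs/en/cross-session-messaging): between your sessions on this machine only <sup>[5](#fn5)</sup>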

## Availability by subscription plan

If you authenticate through a cloud provider or an Anthropic Console API key, this section does not apply to you. When you sign in with a claude.ai account, your plan determines which of the features below are available.

In Enterprise organizations with the [HIPAA configuration](/docs/en/hipaa-setup) applied, some features in this table are turned off.

| Feature | Pro | Max | Ultra | Team | Enterprise |
| :- | :- | :- | :- | :- | :- |
| [Cloud sessions](/docs/en/claude-code-on-the-web) | ✓ | ✓ | ✓ | ✓ | ✓ <sup>[6](#fn6)</sup> |
| [Cloud scheduled tasks](/docs/en/routines) | ✓ | ✓ | ✓ | ✓ | ✓ |
| [`/big-bets`](/docs/en/claude-code-on-the-web#big-bets) | ✗ | ✓ | ✓ | [Premium seats](https://support.claude.com/en/articles/9266767-what-is-the-team-plan) | ✗ |
| [Remote Control](/docs/en/remote-control) | ✓ | ✓ | ✓ | Owner-enabled | Owner-enabled |
| Voice calls in [Desktop, claude.ai/code](/docs/en/desktop#talk-to-claude-in-a-voice-call), and [mobile cloud sessions](/docs/en/mobile#start-and-monitor-cloud-sessions) | ✓ | ✓ | ✓ | ✓ | ✗ |
| [Channels](/docs/en/channels) | ✓ | ✓ | ✓ | Admin-enabled | Admin-enabled |
| [Skills from MCP servers](/docs/en/mcp#requirements-for-skills-from-mcp-servers) | ✓ | ✓ | ✓ | Admin-enabled | Admin-enabled |
| [MCP events](/docs/en/mcp#mcp-events) | ✓ | ✓ | ✓ | ✗ | ✗ |
| Computer use ([CLI](/docs/en/computer-use)) | ✓ | ✓ | ✓ | Owner-enabled | Owner-enabled |
| [Code Review](/docs/en/code-review) | ✗ | ✗ | ✗ | ✓ | ✓ |
| [PR Steward](/docs/en/pr-steward) | ✗ | ✗ | ✗ | ✓ | ✓ |
| [Claude Approvals](/docs/en/approvals) | ✗ | ✗ | ✗ | ✓ | ✓ |
| [Artifacts](/docs/en/artifacts) | ✓ | ✓ | ✓ | ✓ | ✓ |
| [Analytics dashboard and contribution metrics](/docs/en/analytics) | ✗ | ✗ | ✗ | ✓ | ✓ |
| [Enterprise Analytics API](/docs/en/analytics#access-data-programmatically) | ✗ | ✗ | ✗ | ✗ | ✓ |
| [Server-managed settings](/docs/en/server-managed-settings) | ✗ | ✗ | ✗ | ✓ | ✓ |
| [SSO](https://support.claude.com/en/articles/9266767-what-is-the-team-plan) | ✗ | ✗ | ✗ | ✓ | ✓ |
| SCIM | ✗ | ✗ | ✗ | ✗ | ✓ |
| [Compliance API](https://platform.claude.com/docs/en/api/compliance) | ✗ | ✗ | ✗ | ✗ | ✓ |
| [Zero Data Retention](/docs/en/zero-data-retention) | ✗ | ✗ | ✗ | ✗ | ✓ <sup>[7](#fn7)</sup> |

<sup>6</sup> On Enterprise, requires [a seat that includes Claude Code](https://support.claude.com/en/articles/11845131-use-claude-code-with-your-team-or-enterprise-plan). See [Use Claude Code in the cloud](/docs/en/claude-code-on-the-web).\
<sup>7</sup> Not included in the standard Enterprise plan. Requires separate enablement by Anthropic for qualified accounts. See [Zero Data Retention](/docs/en/zero-data-retention).

For pricing and the full plan comparison, see [Team plans](https://support.claude.com/en/articles/9266767-what-is-the-team-plan) and [Enterprise plans](https://support.claude.com/en/articles/9797531-what-is-the-enterprise-plan).
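
The plan table distinguishes features that are unavailable from features that someone in your organization must turn on first. This sketch copies five rows of the table and reports which plans cover a set of features and what still needs enabling. The `plans_offering` helper and the short cell labels are hypothetical, and it ignores the HIPAA configuration and footnote conditions.

```python
PLANS = ("Pro", "Max", "Ultra", "Team", "Enterprise")

# Five rows from the plan table. Hypothetical labels: "yes" and "no" for the
# check and cross marks, "owner" and "admin" for who must enable the feature.
ROWS = {
    "Remote Control": ("yes", "yes", "yes", "owner", "owner"),
    "Channels": ("yes", "yes", "yes", "admin", "admin"),
    "MCP events": ("yes", "yes", "yes", "no", "no"),
    "Code Review": ("no", "no", "no", "yes", "yes"),
    "SCIM": ("no", "no", "no", "no", "yes"),
}


def plans_offering(required: list[str]) -> dict[str, list[str]]:
    """Hypothetical helper: map each qualifying plan to features needing enablement."""
    result: dict[str, list[str]] = {}
    for index, plan in enumerate(PLANS):
        cells = {feature: ROWS[feature][index] for feature in required}
        if "no" in cells.values():
            continue  # the plan lacks at least one required feature
        result[plan] = [name for name, cell in cells.items() if cell != "yes"]
    return result


print(plans_offering(["Remote Control", "Code Review"]))
# {'Team': ['Remote Control'], 'Enterprise': ['Remote Control']}
```

An empty result means no single plan covers the set. For example, the table lists MCP events only for Pro, Max, and Ultra, and Code Review only for Team and Enterprise.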

### Ultra plan

Ultra is the new name for the Max 20x plan, and Max is the new name for Max 5x. To check which plan you're on, see your subscription on claude.ai.

In Claude Code, Max and Ultra have the same features, listed in the Max and Ultra columns of the [availability table](#availability-by-subscription-plan). For usage limits and pricing, see the [Claude pricing page](https://claude.com/pricing).

## Model availability

For which Claude models and context-window sizes are available per provider and region, see [Model configuration](/docs/en/model-config) and the [Models overview](https://platform.claude.com/docs/en/about-claude/models/overview). Vision, PDF input, and extended thinking are model capabilities rather than Claude Code features and work on every provider that offers the model. [Prompt caching](/docs/en/prompt-caching) works the same way on most providers; on Amazon Bedrock, support varies by model.

## Related resources

* [Enterprise deployment overview](/docs/en/third-party-integrations): compare authentication, billing, and regions across providers
* Provider setup guides: [Amazon Bedrock](/docs/en/amazon-bedrock), [Claude Platform on AWS](/docs/en/claude-platform-on-aws), [Claude Models on Google Cloud (Anthropic managed)](/docs/en/claude-models-on-google-cloud-anthropic-managed), [Google Cloud's Agent Platform](/docs/en/google-vertex-ai), [Microsoft Foundry](/docs/en/microsoft-foundry)
* [Platforms and integrations](/docs/en/platforms): where Claude Code runs, including the CLI, Desktop, IDE extensions, web, mobile, and CI/CD