# Run Claude Code through a gateway
Source: https://code.claude.com/docs/en/gateways

Route Claude Code through a self-hosted gateway for centralized credentials, usage tracking, and cost controls. Covers the architecture, Anthropic's Claude apps gateway, and using other gateway products.

A gateway is a proxy your organization runs between Claude Code and a model provider. Developers authenticate to the gateway rather than holding provider credentials, so authentication, usage tracking, budgets, and audit logging happen in one place you control.

Claude Code includes a self-hosted gateway, [Claude apps gateway](/docs/en/claude-apps-gateway), in the `claude` binary. If your organization already runs an [LLM gateway](/docs/en/llm-gateway), Claude Code works with that too.

## How a gateway works

Claude Code sends each model request to the gateway. The gateway authenticates the developer, applies the access and budget rules you configure, and forwards the request to your provider with the organization's credential.
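The following is a minimal sketch of that sequence, not the implementation of any gateway. The `Developer` record, `handle_request`, the `forward` callback, the status codes, the order of the access and budget checks, and the per-request cost estimate in cents are all assumptions made for illustration.

```python
from dataclasses import dataclass
from typing import Callable


@dataclass
class Developer:
    """Hypothetical per-developer rules stored by the gateway."""
    name: str
    allowed_models: set[str]
    budget_cents: int


def handle_request(
    token: str,
    model: str,
    cost_cents: int,
    developers: dict[str, Developer],
    provider_key: str,
    forward: Callable[[str, str], str],
) -> tuple[int, str]:
    """Hypothetical handler; the status codes are an assumption."""
    # Authenticate the developer by their gateway credential.
    developer = developers.get(token)
    if developer is None:
        return 401, "unknown developer credential"

    # Apply the configured access rule, then the budget rule.
    if model not in developer.allowed_models:
        return 403, "model not allowed"
    if cost_cents > developer.budget_cents:
        return 429, "budget exhausted"

    # Charge the budget and forward with the organization's credential.
    developer.budget_cents -= cost_cents
    return 200, forward(provider_key, model)
```

In this sketch a rejected request returns before `forward` runs, so it never reaches the provider.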

The provider can be Anthropic's API or a [cloud provider](/docs/en/third-party-integrations) such as Amazon Bedrock, Google Cloud's Agent Platform, or Microsoft Foundry. With Claude apps gateway, or another gateway that exposes a single Anthropic-format endpoint, you can change providers without reconfiguring developer machines, because they keep calling the same gateway endpoint.
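A rough sketch of why the switch stays on the gateway side: the URL the client calls is fixed, and only a gateway setting selects the upstream. The hostnames, `UPSTREAMS`, and `upstream_url` are hypothetical, and the sketch assumes every upstream accepts the same path.

```python
from urllib.parse import urlsplit

# Hypothetical upstream table, held only on the gateway.
UPSTREAMS = {
    "provider-a": "https://provider-a.example.com",
    "provider-b": "https://provider-b.example.com",
}


def upstream_url(client_url: str, active: str) -> str:
    """Map the URL the client called onto the active upstream."""
    # Assumption: the path carries over unchanged to every upstream.
    return UPSTREAMS[active] + urlsplit(client_url).path


# Hypothetical gateway address; it's the same for either upstream.
CLIENT_URL = "https://gateway.example.com/v1/messages"
```

Cloud providers use their own paths and authentication, so a real gateway also translates the request rather than only swapping the host.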

![Diagram showing Claude Code routing through a gateway. In a developer machines zone, the Claude Code CLI and VS Code extension send requests to the gateway address with a per-developer credential. In a zone labeled your infrastructure, the gateway handles authentication, usage tracking, budgets, and routing, and forwards requests with your organization's credential. In a model providers zone, a solid arrow leads to the provider you configure, shown as the Anthropic API, and dashed arrows lead to other provider options, illustrated with Amazon Bedrock, Google Cloud, and Microsoft Foundry as examples.](https://mintcdn.com/claude-code/gL7ZNMqlDOLl_1GR/images/llm-gateway-flow.svg?fit=max\&auto=format\&n=gL7ZNMqlDOLl_1GR\&q=85\&s=bb21b971604043e7da29cd572941b204)

Two kinds of credential are involved:

* **Developer credential**: each developer has their own, issued by the gateway or through a [company sign-in](/docs/en/llm-gateway-rollout#set-up-sign-in-with-company-accounts). It authenticates them to the gateway and identifies them in usage tracking.
* **Provider credential**: the gateway holds it and uses it to call your provider account.
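One way to picture how the two credentials relate is a header swap at the gateway. This sketch assumes the developer credential arrives as a bearer token and the provider expects an `x-api-key` header; the token values, `outbound_headers`, and the request counter are hypothetical.

```python
from collections import Counter

# Hypothetical values; a real gateway would load these from secure storage.
DEVELOPER_TOKENS = {"dev-token-alice": "alice"}
PROVIDER_KEY = "org-provider-key"
requests_by_developer: Counter = Counter()


def outbound_headers(inbound: dict[str, str]) -> dict[str, str]:
    """Replace the developer credential with the provider credential."""
    # Header names are case-insensitive, so normalize them first.
    headers = {name.lower(): value for name, value in inbound.items()}

    # Assumption: the developer credential is a bearer token. Removing it
    # here keeps it from being sent upstream.
    token = headers.pop("authorization", "").removeprefix("Bearer ")
    developer = DEVELOPER_TOKENS.get(token)
    if developer is None:
        raise PermissionError("unknown developer credential")

    # The developer credential identifies who made the request.
    requests_by_developer[developer] += 1

    # Assumption: the provider reads its credential from x-api-key.
    headers["x-api-key"] = PROVIDER_KEY
    return headers
```

Because the swap happens on the gateway, revoking one developer means removing their token, with no change to the provider credential.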

## Choose a gateway

Claude Code works with Anthropic's own gateway or with a gateway your organization already runs.

### Claude apps gateway

Claude apps gateway is Anthropic's self-hosted gateway, included in the `claude` binary. Its upstream can be Amazon Bedrock, Claude Platform on AWS, Google Cloud, Microsoft Foundry, or the Anthropic API. Developers sign in with your corporate identity provider (IdP) through `/login`. The gateway enforces model access and [managed settings](/docs/en/managed-settings) by IdP group and emits [OpenTelemetry Protocol (OTLP)](/docs/en/monitoring-usage) usage metrics to your own observability stack.
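A minimal sketch of model access by IdP group, using the `availableModels` allowlist name from this page. The group names are sample data, and the Python layout is for illustration, not the gateway's configuration format. The gateway evaluates policies in order; by default the first match is selected, then merged onto the `match: {}` catch-all base, so a developer in several groups gets only the first matching policy.

```python
# Sample groups, listed in evaluation order.
GROUP_POLICIES = {
    "contractors": {"availableModels": ["claude-sonnet-4-6"]},
    "engineering": {"availableModels": ["claude-sonnet-4-6", "claude-opus-4-8"]},
}
# Catch-all: matches everyone who authenticated.
CATCH_ALL = {"availableModels": ["claude-sonnet-4-6"]}


def available_models(idp_groups: list[str]) -> set[str]:
    """Return the models a developer in these IdP groups may use."""
    for group, policy in GROUP_POLICIES.items():
        # The first matching policy is selected, and it inherits any key
        # it doesn't set from the catch-all.
        if group in idp_groups:
            return set({**CATCH_ALL, **policy}["availableModels"])
    return set(CATCH_ALL["availableModels"])
```

With policy keyed on groups, moving a developer between groups in the identity provider changes their access without a per-person rule.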

See [Availability and limitations](/docs/en/claude-apps-gateway#availability-and-limitations) for what isn't available in gateway sessions.

> [!NOTE]
>
> Gateway sign-in is a browser SSO step that a developer approves, so it doesn't suit unattended jobs. Point CI pipelines directly at your upstream provider instead, such as Amazon Bedrock. See [CI pipelines and remote machines](/docs/en/claude-apps-gateway#ci-pipelines-and-remote-machines).

See [Claude apps gateway](/docs/en/claude-apps-gateway) to deploy it.

### Other gateways

If your organization already runs an LLM gateway or API gateway, you can use it instead. Anthropic doesn't endorse, maintain, or audit other gateway products, and doesn't support routing Claude Code to non-Claude models through any gateway. See [Other LLM gateways](/docs/en/llm-gateway) for the admin rollout checklist, what a gateway must implement, and how to point Claude Code at it.

## Subscriptions and gateways

When developers connect through a gateway with a gateway credential, usage is billed to your organization's provider account at API rates, and their claude.ai subscriptions aren't used or charged.

If you set only `ANTHROPIC_BASE_URL`, with no gateway credential or [company sign-in](/docs/en/llm-gateway-rollout#set-up-sign-in-with-company-accounts), a saved claude.ai login stays the active credential. Requests still route through the gateway, but the subscription's usage limits and billing apply. [Other LLM gateways](/docs/en/llm-gateway#subscriptions-and-gateways) covers that configuration and what the gateway has to forward for it to work.
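The two billing cases can be sketched as a small decision function for sessions whose requests route through a gateway. `billed_to` and its parameters are hypothetical, and treating a company sign-in the same as a gateway credential is an assumption based on both being developer credentials.

```python
from typing import Optional


def billed_to(
    gateway_credential: bool,
    company_sign_in: bool,
    saved_claude_ai_login: bool,
) -> Optional[str]:
    """Hypothetical summary of who pays when requests go through a gateway."""
    # Assumption: a company sign-in counts as a gateway credential.
    if gateway_credential or company_sign_in:
        return "provider account"

    # Only ANTHROPIC_BASE_URL is set, so the saved login stays active.
    if saved_claude_ai_login:
        return "subscription"

    # Other combinations are outside the cases described here.
    return None
```

The base URL isn't an input because it decides only where requests go; the active credential decides who is billed.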

## Configure separately from the gateway

A gateway routes model API requests. Configure these parts separately from the gateway:

* **Which model answers**: pick the model with the `/model` command or [model environment variables](/docs/en/model-config#setting-your-model). Claude apps gateway can bound the choice with a per-group `availableModels` allowlist.
* **Other network traffic**: Claude Code itself sends version checks and downloads directly to Anthropic, separate from the gateway path. Your network still needs egress to the [required domains](/docs/en/network-config). To reduce that traffic, see [Turn off traffic outside the gateway path](/docs/en/llm-gateway-connect#turn-off-traffic-outside-the-gateway-path).
* **Client telemetry**: Claude Code disables its Anthropic-bound client analytics when a session signs in to a Claude apps gateway. To keep pre-sign-in startup analytics off as well, deliver [`DISABLE_TELEMETRY`](/docs/en/managed-settings#turn-telemetry-off-for-your-organization) in the [client-side managed settings](/docs/en/claude-apps-gateway-config#client-side-managed-settings) on each device.
* **Client telemetry on other gateways**: for the telemetry defaults, see [Default behaviors by API provider](/docs/en/data-usage#default-behaviors-by-api-provider).
* **Telemetry destinations**: where Claude Code sends a gateway session's telemetry depends on how the session signed in. See [What's enforced on developers](/docs/en/claude-apps-gateway#whats-enforced-on-developers) for the export destination of each kind of session.
* **Corporate HTTP proxies**: Claude Code sends its requests, including those to the gateway, through the proxy in `HTTPS_PROXY`. If your network requires a proxy, [configure it](/docs/en/network-config). If the proxy applies to a Claude apps gateway you host, [sign-in](/docs/en/claude-apps-gateway#prerequisites) requires either that the proxy's hostname resolve to private addresses or that the gateway host be listed in `NO_PROXY`.

## Next steps

Which page to read next depends on who runs the gateway.

* [Claude apps gateway](/docs/en/claude-apps-gateway) to deploy Anthropic's self-hosted gateway with SSO sign-in and OTLP telemetry
* [Other LLM gateways](/docs/en/llm-gateway) for what a gateway your organization already runs must implement, and how to point Claude Code at it
* [Set up Claude Code for your organization](/docs/en/admin-setup) for the wider rollout decisions, of which a gateway is one part