# Claude Code on Google Cloud's Agent Platform
Source: https://code.claude.com/docs/en/google-vertex-ai

Learn about configuring Claude Code through Google Cloud's Agent Platform, formerly Vertex AI, including setup, IAM configuration, and troubleshooting.

This page covers one of the two ways to use Claude through your Google Cloud project: Google Cloud's Agent Platform, formerly Vertex AI, which Google manages.

> [!NOTE]
>
> If you use Claude Models on Google Cloud (Anthropic managed), or you use Agent Platform in the **Code** tab of the Claude Desktop app, you need different setup steps:
>
> * **Claude Models on Google Cloud (Anthropic managed)**: follow [its Claude Code setup page](/docs/en/claude-models-on-google-cloud-anthropic-managed)
> * **Code tab, when your organization installed the Claude Desktop app**: ask your administrator to [configure the app for Agent Platform](https://claude.com/docs/third-party/claude-desktop/vertex)
> * **Code tab, when you install the Claude Desktop app yourself**: follow the [single-machine setup steps](https://claude.com/docs/third-party/claude-desktop/installation#single-machine-setup) and enter the [connection and model values for Agent Platform](https://claude.com/docs/third-party/claude-desktop/vertex#configure-the-app)
>
> To check which of the two Google Cloud offerings you use, see [Which offering are you using?](https://platform.claude.com/docs/en/build-with-claude/claude-models-on-google-cloud/overview#which-offering-are-you-using)

## Prerequisites

Before configuring Claude Code with Google Cloud's Agent Platform, ensure you have:

* A Google Cloud Platform (GCP) account with billing enabled
* A GCP project with the Agent Platform API enabled
* Access to the Claude models you want to use (for example, Claude Sonnet 4.6)
* Google Cloud SDK (`gcloud`) installed and configured
* Quota allocated in the GCP region you plan to use
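
Two of these prerequisites are visible from the command line. This is a minimal sketch, assuming your account can list services in the project; `check_prerequisites` is a hypothetical helper name, and it doesn't check billing, model access, or quota.

```bash theme={null}
# Hypothetical helper: checks that gcloud is installed and the API is enabled
check_prerequisites() {
  local project="$1" enabled

  if ! command -v gcloud >/dev/null 2>&1; then
    echo "gcloud is not installed"
    return 1
  fi

  # Prints the service name only when it is enabled in the project
  enabled=$(gcloud services list --enabled --project="$project" \
    --filter="config.name=aiplatform.googleapis.com" \
    --format="value(config.name)")

  if [ "$enabled" != "aiplatform.googleapis.com" ]; then
    echo "Agent Platform API is not enabled in $project"
    return 1
  fi

  echo "gcloud found and API enabled in $project"
}
```

Run it as `check_prerequisites YOUR-PROJECT-ID`.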

To sign in with your own Google Cloud credentials, follow [Sign in with Agent Platform](#sign-in-with-agent-platform) below. To deploy Claude Code across a team, use the [manual setup](#set-up-manually) steps and [pin your model versions](#5-pin-model-versions) before rolling out.

## Sign in with Agent Platform

If you have Google Cloud credentials and want to start using Claude Code through Google Cloud's Agent Platform, the login wizard walks you through the setup. You complete the GCP-side prerequisites once per project; the wizard handles the Claude Code side.

**1. Enable Claude models in your GCP project**

[Enable the Agent Platform API](#1-enable-agent-platform-api) for your project, then request access to the Claude models you want in the [Agent Platform Model Garden](https://console.cloud.google.com/vertex-ai/model-garden). See [IAM configuration](#iam-configuration) for the permissions your account needs.

**2. Start Claude Code and choose Google Cloud's Agent Platform**

Run `claude`. At the login prompt, select **3rd-party platform**, then **Google Vertex AI**, the label the login prompt still uses for Google Cloud's Agent Platform. If you're already signed in, run `/login` to open the same menu.

**3. Follow the wizard prompts**

Choose how you authenticate to Google Cloud: Application Default Credentials from `gcloud`, a service account key file, or credentials already in your environment. The wizard asks for your project and region, verifies which Claude models your project can invoke, and lets you pin them. It saves the result to the `env` block of your [user settings file](/docs/en/settings), so you don't need to export environment variables yourself.

After you've signed in, run `/setup-vertex` any time to reopen the wizard and change your credentials, project, region, or model pins. The model pin step starts from your currently pinned models. The wizard writes to `~/.claude/settings.json`, or to `$CLAUDE_CONFIG_DIR/settings.json` when [`CLAUDE_CONFIG_DIR`](/docs/en/env-vars#variables) is set.
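
To find the file the wizard wrote, you can apply the same rule in your shell. In this sketch, `settings_file` is a hypothetical helper name.

```bash theme={null}
# Hypothetical helper: prints the settings file location described above
settings_file() {
  printf '%s/settings.json\n' "${CLAUDE_CONFIG_DIR:-$HOME/.claude}"
}
```

If you have `jq` installed, `jq .env "$(settings_file)"` shows the values the wizard saved.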

## Region configuration

Claude Code supports [global](https://cloud.google.com/blog/products/ai-machine-learning/global-endpoint-for-claude-models-generally-available-on-vertex-ai), multi-region, and regional Agent Platform endpoints. Set `CLOUD_ML_REGION` to `global`, a multi-region location such as `eu` or `us`, or a specific region such as `us-east5`. Claude Code selects the correct hostname for each form, including the `aiplatform.eu.rep.googleapis.com` and `aiplatform.us.rep.googleapis.com` hosts for multi-region locations.

> [!NOTE]
>
> Model availability varies across [specific regions](https://cloud.google.com/vertex-ai/generative-ai/docs/learn/locations#genai-partner-models), multi-region locations, and [global endpoints](https://cloud.google.com/vertex-ai/generative-ai/docs/partner-models/use-partner-models#supported_models). If a model isn't offered in your location, switch to a location that supports it or specify a model that your location supports.
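
The mapping from `CLOUD_ML_REGION` to a hostname can be sketched as follows. The two multi-region hosts come from this section. The global and regional forms are assumptions based on Google's usual endpoint naming, and `vertex_host` is a hypothetical helper, not Claude Code's implementation.

```bash theme={null}
# Hypothetical helper: maps a CLOUD_ML_REGION value to a hostname
vertex_host() {
  case "$1" in
    # Assumption: the global endpoint has no location in its hostname
    global) echo "aiplatform.googleapis.com" ;;
    # Multi-region locations use the rep.googleapis.com hosts
    eu | us) echo "aiplatform.$1.rep.googleapis.com" ;;
    # Assumption: regional endpoints prefix the hostname with the region
    *) echo "$1-aiplatform.googleapis.com" ;;
  esac
}

vertex_host eu   # prints aiplatform.eu.rep.googleapis.com
```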

## Set up manually

To configure Google Cloud's Agent Platform through environment variables instead of the wizard, for example in CI or a scripted enterprise rollout, follow the steps below.

### 1. Enable Agent Platform API

Enable the Agent Platform API in your GCP project. Replace `YOUR-PROJECT-ID` with your GCP project ID here and in the configuration step below:

```bash theme={null}
# Set your project ID
gcloud config set project YOUR-PROJECT-ID

# Enable Agent Platform API
gcloud services enable aiplatform.googleapis.com
```

### 2. Request model access

Request access to Claude models in Google Cloud's Agent Platform:

1. Go to the [Agent Platform Model Garden](https://console.cloud.google.com/vertex-ai/model-garden)
2. Search for "Claude"
3. Request access to the Claude models you want to use (for example, Claude Sonnet 4.6)
4. Wait for approval, which may take 24-48 hours

#### Data sharing on Agent Platform

Claude Opus 5.6, the default Opus model, is a [Covered Model](https://platform.claude.com/docs/en/manage-claude/api-and-data-retention#model-specific-data-retention-requirements). Unless Anthropic or Google has confirmed that your project can use it with zero data retention, you must share its prompts and responses with Anthropic. Shared prompts and responses are retained for at least 30 days.

If your project isn't confirmed for zero data retention, Agent Platform rejects requests to this model with a 403 error that says it `requires data sharing`, until you turn on data sharing.

You can resolve the error in either of these ways:

* **Switch to Claude Opus 5.5**: if you need zero data retention, follow the steps in [Confirm zero data retention for Opus 5.5](#confirm-zero-data-retention-for-opus-5-5).
* **Turn on data sharing**: open the Claude Opus 5.6 page from [Anthropic's Claude on Google Cloud models](https://docs.cloud.google.com/gemini/platform/models/partner-models/claude) and follow its data sharing step for each location you use.

#### Confirm zero data retention for Opus 5.5

Requests to Claude Opus 5.5 can be stored while data sharing or the **Enable advanced AI capabilities** setting is on for that model in your project. Follow these steps in order:

1. If your project has [Cyber Verification Program](https://platform.claude.com/docs/en/manage-claude/enterprise-frontier-safeguards/cyber-verification-program#agent-platform) access, ask your account team before you change either setting.
2. [Turn off both settings](https://platform.claude.com/docs/en/manage-claude/enterprise-frontier-safeguards/platforms-claude-on-google-cloud#turn-off-retention-and-sharing) in every location you use, for Opus 5.5 and any other model your sessions use, such as [auto mode's classifier model](/docs/en/permission-modes#default-classifier-model).
3. Ask your Anthropic account team to confirm that zero data retention is in effect in your project for Opus 5.5 and any other model your sessions use.
4. After they confirm it, [set your model](/docs/en/model-config#setting-your-model) to `claude-opus-5-5`. Keep it there until your account team confirms that your project can use Claude Opus 5.6 with zero data retention.
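
The last step can be done with environment variables. This sketch assumes your account team has already confirmed zero data retention. Pinning the `opus` alias as well is a suggestion rather than one of the required steps.

```bash theme={null}
# Use Opus 5.5 as the primary model
export ANTHROPIC_MODEL='claude-opus-5-5'

# Suggestion (not a required step): point the opus alias at the same version
export ANTHROPIC_DEFAULT_OPUS_MODEL='claude-opus-5-5'
```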

### 3. Configure GCP credentials

Claude Code uses standard [Google Cloud authentication](https://cloud.google.com/docs/authentication).

Claude Code supports [X.509 certificate-based Workload Identity Federation](https://cloud.google.com/iam/docs/workload-identity-federation-with-x509-certificates) through the same Application Default Credentials chain. Set `GOOGLE_APPLICATION_CREDENTIALS` to the path of your credential configuration file.

> [!NOTE]
>
> Claude Code sends Agent Platform requests to the project in `ANTHROPIC_VERTEX_PROJECT_ID`, even when `GCLOUD_PROJECT`, `GOOGLE_CLOUD_PROJECT`, or the credential file referenced by `GOOGLE_APPLICATION_CREDENTIALS` names a different project.
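
A file-based setup keeps the identity and the target project in separate variables. This is a minimal sketch; the file path is a hypothetical placeholder for your own credential configuration or service account key file.

```bash theme={null}
# Hypothetical path: replace with your credential configuration or key file
export GOOGLE_APPLICATION_CREDENTIALS="$HOME/gcp/credential-config.json"

# Requests go to this project, whichever project the file above names
export ANTHROPIC_VERTEX_PROJECT_ID=YOUR-PROJECT-ID
```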

#### Advanced credential configuration

Claude Code supports automatic credential refresh for GCP through the `gcpAuthRefresh` setting. Add it to your Claude Code [settings file](/docs/en/settings), for example `~/.claude/settings.json`. When Claude Code detects that your GCP credentials are expired or cannot be loaded, it runs the configured command to obtain new credentials before retrying the request.

```json theme={null}
{
  "gcpAuthRefresh": "gcloud auth application-default login",
  "env": {
    "ANTHROPIC_VERTEX_PROJECT_ID": "your-project-id"
  }
}
```

Before running the command, Claude Code requests an access token with your current credentials to confirm they're actually expired, and skips the command when they still work.

If the check doesn't finish within five seconds, Claude Code also skips the command and runs it only after a request fails with a credential error.

Claude Code shows you the command's output but can't send it interactive input. This works well for browser-based authentication flows, where the CLI shows a URL and you complete authentication in the browser. The refresh command times out after three minutes if authentication doesn't complete.

If you set `gcpAuthRefresh` in project settings such as `.claude/settings.json`, Claude Code runs it under the same [workspace trust rule as hooks in settings files](/docs/en/permissions#what-runs-before-you-trust-a-folder), which includes `-p` sessions in folders you've never trusted.
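
The check-then-refresh sequence can be sketched in the shell. This models the described behavior and is not Claude Code's implementation. It assumes the GNU coreutils `timeout` command is available, and `refresh_if_expired` is a hypothetical helper name.

```bash theme={null}
# Hypothetical helper: models the refresh decision
# Assumption: GNU timeout is installed (it exits with 124 when the limit is reached)
refresh_if_expired() {
  local check_cmd="$1" refresh_cmd="$2" rc=0

  # Give the credential check five seconds
  timeout 5 sh -c "$check_cmd" >/dev/null 2>&1 || rc=$?

  case "$rc" in
    0) echo "credentials valid, skipping refresh" ;;
    124) echo "check timed out, deferring refresh" ;;
    # Check failed: run the refresh with no stdin and a three-minute limit
    *) timeout 180 sh -c "$refresh_cmd" </dev/null ;;
  esac
}
```

For example, `refresh_if_expired 'gcloud auth application-default print-access-token' 'gcloud auth application-default login'` runs the login only when the token request fails within the time limit.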

### 4. Configure Claude Code

Set the following environment variables:

> [tab] Bash or Zsh
>
> ```bash theme={null}
> # Enable Agent Platform integration
> export CLAUDE_CODE_USE_VERTEX=1
> export CLOUD_ML_REGION=global
> export ANTHROPIC_VERTEX_PROJECT_ID=YOUR-PROJECT-ID
>
> # Optional: Override the Agent Platform endpoint URL for custom endpoints or gateways
> # export ANTHROPIC_VERTEX_BASE_URL=https://aiplatform.googleapis.com/v1
>
> # When CLOUD_ML_REGION=global, override region for models that don't support global endpoints
> # export VERTEX_REGION_CLAUDE_HAIKU_4_5=us-east5
> # export VERTEX_REGION_CLAUDE_4_6_SONNET=europe-west1
> ```

> [tab] PowerShell
>
> ```powershell theme={null}
> # Enable Agent Platform integration
> $env:CLAUDE_CODE_USE_VERTEX = "1"
> $env:CLOUD_ML_REGION = "global"
> $env:ANTHROPIC_VERTEX_PROJECT_ID = "YOUR-PROJECT-ID"
>
> # Optional: Override the Agent Platform endpoint URL for custom endpoints or gateways
> # $env:ANTHROPIC_VERTEX_BASE_URL = "https://aiplatform.googleapis.com/v1"
>
> # When CLOUD_ML_REGION=global, override region for models that don't support global endpoints
> # $env:VERTEX_REGION_CLAUDE_HAIKU_4_5 = "us-east5"
> # $env:VERTEX_REGION_CLAUDE_4_6_SONNET = "europe-west1"
> ```

Most model versions have a corresponding `VERTEX_REGION_CLAUDE_*` variable, listed in the [environment variables reference](/docs/en/env-vars#variables). Check the [Agent Platform Model Garden](https://console.cloud.google.com/vertex-ai/model-garden) to see which models support global endpoints and which are regional only.

If a region value doesn't look like a region or location name, for example because it contains a slash, dot, or space, Claude Code treats the variable as unset. Each variable then falls back to a different source:

* `VERTEX_REGION_CLAUDE_*`: falls back to the variable that its [reference row](/docs/en/env-vars#variables) names, if any, then to `CLOUD_ML_REGION`
* `CLOUD_ML_REGION`: falls back to `us-east5`
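
The fallback order above can be sketched as a short chain. Both function names are hypothetical, and the validity test is an approximation that rejects only empty values and the three characters named above.

```bash theme={null}
# Hypothetical helper; approximation: rejects empty values, slashes, dots, and spaces
valid_region() {
  case "$1" in
    "" | */* | *.* | *" "*) return 1 ;;
    *) return 0 ;;
  esac
}

# Hypothetical helper
# $1: value of the model's VERTEX_REGION_CLAUDE_* variable
# $2: value of the fallback variable its reference row names, if any
resolve_region() {
  local candidate
  for candidate in "${1:-}" "${2:-}" "${CLOUD_ML_REGION:-}"; do
    if valid_region "$candidate"; then
      echo "$candidate"
      return 0
    fi
  done
  # Nothing usable was set
  echo "us-east5"
}
```

With `CLOUD_ML_REGION=global`, `resolve_region "europe west1"` skips the malformed value and prints `global`.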

[Prompt caching](/docs/en/prompt-caching) is enabled automatically. To disable it, set `DISABLE_PROMPT_CACHING=1`. To request a 1-hour cache TTL instead of the 5-minute default, set `ENABLE_PROMPT_CACHING_1H=1`; cache writes with a 1-hour TTL are billed at a higher rate. To set different TTLs for your main conversation and for the requests Claude Code makes outside it, [choose the TTL yourself](/docs/en/prompt-caching#choose-the-ttl-yourself).
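
As a minimal sketch, assuming you accept the higher write price, this requests the longer TTL and leaves caching on:

```bash theme={null}
# Request the 1-hour TTL (cache writes are billed at a higher rate)
export ENABLE_PROMPT_CACHING_1H=1

# Alternative: turn prompt caching off entirely
# export DISABLE_PROMPT_CACHING=1
```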

To raise your rate limits, contact Google Cloud support.

The `/logout` command is unavailable on Google Cloud's Agent Platform because authentication is handled through Google Cloud credentials.

Claude Code decides between [MCP tool search](/docs/en/mcp#scale-with-mcp-tool-search) and upfront loading by model generation:

* **Claude Opus 4.5, Sonnet 4.5, Haiku 4.5, and later**: Claude Code enables tool search by default.
* **Earlier models**: Claude Code loads MCP tool definitions upfront, because their Agent Platform serving stacks reject the required beta header. Setting `ENABLE_TOOL_SEARCH=true` doesn't override this.

### 5. Pin model versions

> [!WARNING]
>
> Pin specific model versions when deploying to multiple users. Without pinning, model aliases such as `sonnet` and `opus` resolve to Claude Code's built-in default for Google Cloud's Agent Platform, which can lag the newest release and may not yet be enabled in your project. Claude Code [falls back](#startup-model-checks) to an earlier or lower-tier model at startup when the default is unavailable, but pinning lets you control when your users move to a new model.

To pin a model version, set the `ANTHROPIC_DEFAULT_*_MODEL` environment variables to specific Agent Platform model IDs.

For each alias's default version on Google Cloud's Agent Platform, see [Model aliases](/docs/en/model-config#model-aliases). To use Haiku 5.5, run `claude --model claude-haiku-5-5` from your shell on v2.1.293 or later.

This example pins each alias to a specific version:

> [tab] Bash or Zsh
>
> ```bash theme={null}
> export ANTHROPIC_DEFAULT_OPUS_MODEL='claude-opus-4-8'
> export ANTHROPIC_DEFAULT_SONNET_MODEL='claude-sonnet-5'
> export ANTHROPIC_DEFAULT_HAIKU_MODEL='claude-haiku-4-5@20251001'
> ```

> [tab] PowerShell
>
> ```powershell theme={null}
> $env:ANTHROPIC_DEFAULT_OPUS_MODEL = "claude-opus-4-8"
> $env:ANTHROPIC_DEFAULT_SONNET_MODEL = "claude-sonnet-5"
> $env:ANTHROPIC_DEFAULT_HAIKU_MODEL = "claude-haiku-4-5@20251001"
> ```

For current and legacy model IDs, see [Models overview](https://platform.claude.com/docs/en/about-claude/models/overview). See [Model configuration](/docs/en/model-config#pin-models-for-third-party-deployments) for the full list of environment variables.

After you pin, you can also [hide older versions from the `/model` picker](/docs/en/model-config#model-picker-with-a-pinned-model).

Claude Code uses these default models when no pinning variables are set:

| Model type | Default value |
| :- | :- |
| Primary model | `claude-opus-5-6` |
| Small/fast model | `claude-sonnet-5-6` |

Before v2.1.332, the `sonnet` alias and the small/fast model on Google Cloud's Agent Platform were Sonnet 4.5.

Background tasks such as session title generation use the small/fast model, normally a Haiku-class model. On Google Cloud's Agent Platform, Claude Code uses the default Sonnet model for background tasks because Haiku may not be enabled in every project or region. Two selections change which model carries them:

* When you select a primary model with `--model`, `ANTHROPIC_MODEL`, or the `model` setting, background tasks use that model. When Claude Code starts the session on the model you set with [`ANTHROPIC_DEFAULT_MODEL`](/docs/en/model-config#set-a-default-model-for-new-sessions), background tasks use that model too. Setting `ANTHROPIC_DEFAULT_OPUS_MODEL` without `ANTHROPIC_DEFAULT_SONNET_MODEL` also counts as a selection, because the built-in Sonnet model may not be enabled in a project that sets its own Opus version.
* To use Haiku for background tasks, set `ANTHROPIC_DEFAULT_HAIKU_MODEL` to a model ID that is available in your project.

> [!WARNING]
>
> Opus models have a higher per-token price than Sonnet models, so if you don't pin a primary model, you're billed at the Opus rate. To use Sonnet 5 as the primary model, set `ANTHROPIC_MODEL` to its full model ID. A deployment that sets `ANTHROPIC_DEFAULT_SONNET_MODEL` but not `ANTHROPIC_DEFAULT_OPUS_MODEL` keeps that Sonnet model as the default, unless [`enforceAvailableModels`](/docs/en/model-config#enforce-the-allowlist-for-the-default-model) is on.
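
The two ways to run on Sonnet can be sketched as follows, assuming `claude-sonnet-5` is enabled in your project:

```bash theme={null}
# Assumption: claude-sonnet-5 is enabled in your project
# Option 1: select Sonnet 5 as the primary model
export ANTHROPIC_MODEL='claude-sonnet-5'

# Option 2: pin only the Sonnet alias (doesn't apply when enforceAvailableModels is on)
# export ANTHROPIC_DEFAULT_SONNET_MODEL='claude-sonnet-5'
# unset ANTHROPIC_DEFAULT_OPUS_MODEL
```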

To customize models further, set the primary model and the Haiku model directly:

> [tab] Bash or Zsh
>
> ```bash theme={null}
> export ANTHROPIC_MODEL='claude-opus-4-8'
> export ANTHROPIC_DEFAULT_HAIKU_MODEL='claude-haiku-4-5@20251001'
> ```

> [tab] PowerShell
>
> ```powershell theme={null}
> $env:ANTHROPIC_MODEL = "claude-opus-4-8"
> $env:ANTHROPIC_DEFAULT_HAIKU_MODEL = "claude-haiku-4-5@20251001"
> ```

### 6. Verify your configuration

Start Claude Code and run `/status` to confirm the setup. The `API provider` line shows `Google Vertex AI`, and the `GCP project`, `Default region`, and `Model` lines show your project ID, region, and resolved model. If the provider line is missing, the environment variables aren't reaching the process. Confirm they are exported in the shell where you launched `claude`, or set them in the `env` block of your [settings file](/docs/en/settings).
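
A variable that is assigned but not exported never reaches `claude`. This sketch lists which of the three variables from step 4 a child process can't see. `missing_vertex_vars` is a hypothetical helper name, and it doesn't read values from your settings file.

```bash theme={null}
# Hypothetical helper: prints each variable that isn't exported in this shell
missing_vertex_vars() {
  local name
  for name in CLAUDE_CODE_USE_VERTEX CLOUD_ML_REGION ANTHROPIC_VERTEX_PROJECT_ID; do
    # printenv is a child process, so it sees exported variables only
    printenv "$name" >/dev/null || echo "$name"
  done
}
```

Run `missing_vertex_vars` in the shell where you launch `claude`. No output means all three are exported.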

## Startup model checks

At startup, Claude Code checks that your project can use the models it plans to run. The result depends on whether you [pinned a model version](#5-pin-model-versions):

* **You pinned an older model version**: if your project can invoke the newer version, Claude Code prompts you to update the pin. If you accept, Claude Code writes the new model ID to your [user settings file](/docs/en/settings) and restarts.
* **You didn't pin, and the default model isn't available**: Claude Code shows a notice and uses an earlier model version for that session, or a Sonnet model if no Opus version is available. To stop the notice, enable the model that it names or pin a version of that model.
* **You didn't pin, and you have no quota for the default model**: requests can fail until you raise the quota or [pin a model version](#5-pin-model-versions).

Claude Code doesn't prompt you to update these pins:

* A pin in the `env` block of [managed settings](/docs/en/managed-settings)
* On v2.1.354 or later, a pin in the `env` block of project settings, local settings, or settings that you pass with `--settings`
* On v2.1.354 or later, a pin whose [`VERTEX_REGION_CLAUDE_*` variable](#4-configure-claude-code) names a region other than `global`, your default region, or the newer version's region

### Start a session on a specific model

If you [start a session](/docs/en/model-config#setting-your-model) on a specific Sonnet or Opus version, such as with `--model`, Claude Code pins the matching alias to that version for the session. It also skips the startup check for the default that your model replaces. An alias that you already pinned keeps its version.

When you start a session on a model alias such as `opus` or on a model ID Claude Code doesn't recognize, that value doesn't act as a pin.
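
The difference comes down to the value you pass to `--model`. In this sketch both function names are hypothetical, and it assumes Opus 4.8 is enabled in your project.

```bash theme={null}
# Hypothetical wrapper: a specific version pins the opus alias for the session,
# unless you already pinned that alias
start_on_version() {
  claude --model claude-opus-4-8 "$@"
}

# Hypothetical wrapper: an alias doesn't act as a pin
start_on_alias() {
  claude --model opus "$@"
}
```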

### Remembered model refusals

When the startup model checks find a model your project can't invoke, Claude Code can remember the refusal on this machine for up to a day. If your administrator re-enables a current default model, start Claude Code at least ten minutes after the last check to use the model again. To stop Claude Code from remembering refusals, set [`CLAUDE_CODE_SKIP_MODEL_ACCESS_MEMORY=1`](/docs/en/env-vars).

### When your organization enforces a model allowlist

To limit the startup model checks and their [fallback](#startup-model-checks) to models your `availableModels` list permits, set [`enforceAvailableModels`](/docs/en/model-config#enforce-the-allowlist-for-the-default-model) in managed settings. This requires Claude Code v2.1.287 or later.

The checks compare each entry with the model ID they would send to Agent Platform, so write the list in those IDs.

This example permits Opus 4.8 and Sonnet 4.6:

```json theme={null}
{
  "availableModels": ["claude-opus-4-8", "claude-sonnet-4-6"],
  "enforceAvailableModels": true
}
```

For aliases, version prefixes, and `modelOverrides` entries, see [Pin models for third-party deployments](/docs/en/model-config#pin-models-for-third-party-deployments).

### When a model is disabled mid-session

When Agent Platform rejects your session's model as unavailable in your project or region, Claude Code switches your session to another model, and you can keep working. You see a message that starts with `Switched to <fallback> because <model> is not available`. This happens, for example, when an administrator disables the model in [Model Garden](https://console.cloud.google.com/vertex-ai/model-garden) or it isn't served in your region.

If you configured a [fallback model chain](/docs/en/model-config#fallback-model-chains), Claude Code switches to your configured fallback instead. Without a chain, the request fails in cases such as these:

* Your session is on a [pinned model](#5-pin-model-versions)
* Your session is still on the [specific Sonnet or Opus version you started it on](#start-a-session-on-a-specific-model), such as with the `--model` flag
* In this session, you last set `/model` to a specific [non-default](#5-pin-model-versions) Sonnet or Opus version, such as Opus 4.8
* None of the [models Claude Code tries](#startup-model-checks) is available. In [auto mode](/docs/en/permission-modes#enable-auto-mode-on-bedrock-agent-platform-or-foundry), Claude Code only switches to a model auto mode supports on Agent Platform.

If the request fails because the model is unavailable, run [`/model`](/docs/en/model-config#setting-your-model), highlight a model available in your project and region, and press `s` to switch this session.

To have rejected requests fail instead of switching, set [`CLAUDE_CODE_DISABLE_MODEL_ACCESS_FALLBACK=1`](/docs/en/env-vars). If you configured a fallback model chain, remove it as well, because Claude Code still moves to that fallback.
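
For a scripted run where a model switch is unwanted, you can scope the variable to one command. This sketch assumes no fallback model chain is configured, and `run_strict` is a hypothetical helper name.

```bash theme={null}
# Hypothetical helper; assumes no fallback model chain is configured
run_strict() {
  # The assignment applies to this invocation only
  CLAUDE_CODE_DISABLE_MODEL_ACCESS_FALLBACK=1 claude -p "$1"
}
```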

## IAM configuration

Assign the `roles/aiplatform.user` role, which includes the required permission:

* `aiplatform.endpoints.predict`: required for model invocation and token counting

For more restrictive access, create a custom role with only this permission.
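
Both options can be sketched with `gcloud`. The function names and the custom role ID `claudeCodeInvoker` are hypothetical, and the sketch assumes your account can change the project's IAM policy and create roles.

```bash theme={null}
# Hypothetical helper: grants the predefined role
# $1: project ID, $2: member such as user:NAME@example.com
grant_predefined_role() {
  gcloud projects add-iam-policy-binding "$1" \
    --member="$2" \
    --role="roles/aiplatform.user" \
    --condition=None
}

# Hypothetical helper: creates a single-permission role, then grants it
# claudeCodeInvoker is a hypothetical role ID
grant_minimal_role() {
  gcloud iam roles create claudeCodeInvoker \
    --project="$1" \
    --title="Claude Code invoker" \
    --permissions="aiplatform.endpoints.predict" &&
    gcloud projects add-iam-policy-binding "$1" \
      --member="$2" \
      --role="projects/$1/roles/claudeCodeInvoker" \
      --condition=None
}
```

Role creation fails if the role ID already exists, so create the role once per project and repeat only the binding for additional members.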

For details, see the [Agent Platform IAM documentation](https://cloud.google.com/vertex-ai/docs/general/access-control).

## 1M token context window

These models run with the [1M token context window](https://platform.claude.com/docs/en/build-with-claude/context-windows#context-window-sizes-by-model) by default on Google Cloud's Agent Platform, with no `[1m]` suffix needed:

* Fable models
* Sonnet 5 and later
* Haiku 5.5
* Opus 4.7 and later

To keep a 200K window instead, set [`CLAUDE_CODE_DISABLE_1M_CONTEXT=1`](/docs/en/model-config#turn-off-1m-context).

Opus 4.6 and Sonnet 4.6 reach the 1M window when you select their `[1m]` variant. The [setup wizard](#sign-in-with-agent-platform) offers a 1M context option when it pins either model. To enable it for a manually pinned model instead, append `[1m]` to the model ID. See [Pin models for third-party deployments](/docs/en/model-config#pin-models-for-third-party-deployments) for details, including how to use the 1M window without changing the pin.
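
A manual pin with the suffix might look like this, assuming `claude-sonnet-4-6` is enabled in your project:

```bash theme={null}
# Assumption: claude-sonnet-4-6 is enabled in your project
# Pin the sonnet alias to the 1M context variant
export ANTHROPIC_DEFAULT_SONNET_MODEL='claude-sonnet-4-6[1m]'
```

When you pass such an ID as a command argument, quote it so the shell doesn't treat the brackets as a filename pattern.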

Before v2.1.287, the Fable models and Opus 4.7 and later ran with a 200K window by default on Google Cloud's Agent Platform and reached the 1M window through a `[1m]` suffix.

## Troubleshooting

If you encounter "Could not load the default credentials" errors:

* Run `gcloud auth application-default login` to set up Application Default Credentials
* Set `GOOGLE_APPLICATION_CREDENTIALS` to a service account key file path
* See [Configure GCP credentials](#3-configure-gcp-credentials) for all options

If you encounter quota issues:

* Check your current quotas or request a quota increase through the [Cloud Console](https://cloud.google.com/docs/quotas/view-manage)

If you encounter "model not found" 404 errors:

* Confirm the model is enabled in [Model Garden](https://console.cloud.google.com/vertex-ai/model-garden)
* Verify the model is available in the location you specified. Some models are offered only on `global` or multi-region locations such as `eu` and `us`, not in specific regions
* If using `CLOUD_ML_REGION=global`, check that your models support global endpoints in [Model Garden](https://console.cloud.google.com/vertex-ai/model-garden) under "Supported features". For models that don't support global endpoints, either:
  * Specify a supported model via `ANTHROPIC_MODEL` or `ANTHROPIC_DEFAULT_HAIKU_MODEL`, or
  * Set a region or multi-region location using the model's `VERTEX_REGION_CLAUDE_*` variable, listed in the [environment variables reference](/docs/en/env-vars#variables)

If you encounter 429 errors:

* For regional endpoints, ensure the primary model and small/fast model are supported in your selected region
* Consider switching to `CLOUD_ML_REGION=global` for better availability
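
To see how a model responds in a given location without involving Claude Code, you can send one small request and read the HTTP status. This is a sketch: `probe_model` is a hypothetical helper.

```bash theme={null}
# Hypothetical helper: prints the HTTP status of a one-token request
# $1: project ID, $2: location, $3: model ID
probe_model() {
  local project="$1" location="$2" model="$3" api_host

  # Hostname forms for global, multi-region, and regional locations
  case "$location" in
    global) api_host="aiplatform.googleapis.com" ;;
    eu | us) api_host="aiplatform.${location}.rep.googleapis.com" ;;
    *) api_host="${location}-aiplatform.googleapis.com" ;;
  esac

  curl -s -o /dev/null -w '%{http_code}\n' \
    -H "Authorization: Bearer $(gcloud auth application-default print-access-token)" \
    -H "Content-Type: application/json" \
    -d '{"anthropic_version":"2026-10-21","max_tokens":1,"messages":[{"role":"user","content":"ping"}]}' \
    "https://${api_host}/v1/projects/${project}/locations/${location}/publishers/anthropic/models/${model}:rawPredict"
}
```

For example, compare `probe_model YOUR-PROJECT-ID us-east5 claude-sonnet-4-6` with the same call for `global`. A successful probe is a real model request and is billed as one.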

## Additional resources

* [Google Cloud's Agent Platform documentation](https://cloud.google.com/vertex-ai/docs)
* [Google Cloud's Agent Platform pricing](https://cloud.google.com/vertex-ai/pricing)
* [Google Cloud's Agent Platform quotas and limits](https://cloud.google.com/vertex-ai/docs/quotas)