# Set up Claude Code for a HIPAA-ready organization
Source: https://code.claude.com/docs/en/hipaa-setup

Prepare computers and organization settings to run Claude Code under the unified HIPAA configuration, with cloud sessions, scheduled tasks, and Remote Control.

The unified HIPAA configuration is an organization setting on Claude Enterprise plans, for organizations that handle protected health information (PHI) and have a Business Associate Agreement (BAA) with Anthropic. It includes chat, Claude Code (local mode), Cowork (local mode), unified Claude, Claude Code cloud sessions, scheduled tasks that run in the cloud, and Remote Control. It also restricts features in these products.

Applying the unified HIPAA configuration doesn't turn on cloud sessions, cloud scheduled tasks, or Remote Control. Your BAA covers each of these features only after the unified configuration is applied and an Owner has that feature turned on.

Instead of the unified configuration, your organization might have one of these:

* **[The earlier HIPAA configuration](https://support.claude.com/en/articles/17318731#h_0661d987dc)** for Claude Code (local mode) and Cowork (local mode): cloud sessions, cloud scheduled tasks, and Remote Control aren't available under it
* **[HIPAA enabled for chat only](https://support.claude.com/en/articles/17318731#h_8fa7e371d8)**: no HIPAA configuration is applied to Claude Code or Cowork. See [Healthcare compliance (BAA)](/docs/en/legal-and-compliance#healthcare-compliance-baa) for when your BAA extends to Claude Code.

To find out whether the unified configuration is applied, see [Check which configuration is applied](#check-which-configuration-is-applied). On this page, "the HIPAA configuration" means either the unified configuration or the earlier one.

> [!NOTE]
>
> "(local mode)" means a local session, not a [cloud session](/docs/en/claude-code-on-the-web). Local sessions run in one of these places:
>
> * Claude Code in the terminal
> * Claude Code in the Code tab of Claude Desktop
> * Cowork in Claude Desktop
>
> The Claude Code extensions for VS Code and JetBrains aren't part of (local mode). They keep working with the HIPAA configuration applied, but your BAA doesn't cover them. See the [Implementation Guide](https://trust.anthropic.com/resources?s=l1wrssd9hsbi4gak0tp5a6&name=%5Banthropic%5D-hipaa-ready-offering-implementation-guide) for the full list of Eligible Services.

This page is for the IT or security administrator who prepares developers' computers, and for the Owner who turns on cloud features. The Primary Owner of your Claude organization applies the configuration itself. [Unified Claude Coverage for HIPAA customers](https://support.claude.com/en/articles/17318731) explains what your BAA includes, which settings turn off, and how to apply the configuration.

If members of your organization also use Cowork, follow [Set up Cowork (local mode) for a HIPAA-ready organization](https://claude.com/docs/cowork/hipaa-setup) as well.

The table shows when to do each part of the setup:

| When | What to do |
| :- | :- |
| Before the configuration is applied | [Prepare computers](#prepare-computers-before-the-hipaa-configuration-is-applied), starting with a [backup of local work](#back-up-local-work). Read [what applying the unified configuration changes](#what-applying-the-unified-configuration-changes) |
| After it's applied | [Confirm the configuration on a computer](#confirm-the-configuration-on-a-computer), then [check which cloud features stayed on](#what-applying-the-unified-configuration-changes) |
| At least 1 hour after it's applied | [Turn on cloud sessions and Remote Control](#turn-on-cloud-sessions-and-remote-control), if your organization plans to use them |
| Ongoing | [Manage local session data](#manage-local-session-data). Before you give a member access to Claude Code, [have them back up local work](#back-up-local-work) |

## Prepare computers before the HIPAA configuration is applied

We recommend that you complete the tasks in this section before the configuration is applied.

### Back up local work

Ask developers to back up [local work](#manage-local-session-data) before you [deploy managed settings](#deploy-managed-settings). After the configuration is applied, their computers can permanently delete work that has been idle for 30 days, or for the cleanup period you or the developer set. The cleanup covers Code tab sessions, Cowork (local mode) tasks, and Claude Code transcripts and prompt history, and it can start within minutes of the next time the app opens.

If your organization already has the earlier (local mode) configuration, moving to the unified one doesn't delete local work. The cleanup that already runs on developers' computers continues.
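
As a starting point for a backup, here is a minimal sketch that archives the transcript folder, `~/.claude/projects/`. The `backup_transcripts` helper, the archive name, and the destination folder are hypothetical. It covers that one folder only, not prompt history, Cowork tasks, or other Code tab data.

```bash
# Hypothetical helper: archive one folder into a dated tar.gz file
# and print the path of the archive.
backup_transcripts() {
  local src="$1" dest_dir="$2" archive
  [ -d "$src" ] || { echo "no such folder: $src" >&2; return 1; }
  mkdir -p "$dest_dir" || return 1
  # Assumed naming scheme: one archive per day.
  archive="$dest_dir/claude-transcripts-$(date +%Y%m%d).tar.gz"
  # umask 077 makes the new archive readable by its owner only.
  (umask 077 && tar -czf "$archive" -C "$(dirname "$src")" "$(basename "$src")") || return 1
  echo "$archive"
}

# Example (the destination path is a placeholder):
#   backup_transcripts "$HOME/.claude/projects" /path/to/approved/backup
```

Transcripts can contain PHI, so choose a destination that your records policy allows.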

> [!WARNING]
>
> With the HIPAA configuration applied, ask members to back up local work before you give them access to Claude Code. That includes moving them from a **Chat** seat to a **Chat + Claude Code** seat. Once they have access, their computers can permanently delete work that has been idle for 30 days, or for the configured cleanup period.

### Check how developers sign in and connect

The HIPAA configuration takes effect only in sessions where a developer signs in with a Claude Enterprise account and Claude Code connects directly to the Claude API. On any other connection, developers can keep using Claude Code, but the [HIPAA configuration](#what-developers-see-in-claude-code) doesn't apply to the session.

The table shows which connections are eligible. To find out whether your BAA covers a session in a "No" row, see [Unified Claude Coverage for HIPAA customers](https://support.claude.com/en/articles/17318731).

| How Claude Code connects | Eligible for the HIPAA configuration |
| :- | :- |
| A Claude Enterprise account, connecting directly to the Claude API | Yes |
| Amazon Bedrock, Google Cloud's Agent Platform, Microsoft Foundry, Claude Platform on AWS, or a [Claude apps gateway](/docs/en/claude-apps-gateway) | No |
| An [LLM gateway](/docs/en/llm-gateway) or any other custom `ANTHROPIC_BASE_URL` | No |
| `ANTHROPIC_AUTH_TOKEN` or `apiKeyHelper`, on a computer with no Claude Enterprise sign-in | No |
| A Claude Console API key or [federation credentials](/docs/en/authentication#anthropic-profiles-and-federation-credentials) | No. These sessions belong to a Claude Console organization, which has its own agreement and settings |

#### Check how a computer connects

Open a terminal on the computer, run `claude`, and enter `/status` at the prompt. The **Status** tab shows these lines:

| Line | When it appears |
| :- | :- |
| `Login method` and `Organization` | The session is signed in with a claude.ai account. For a Claude Enterprise account, `Login method` reads `Claude Enterprise account` and `Organization` shows your organization |
| `API provider` | Only when the session uses a cloud provider or a Claude apps gateway |
| `Anthropic base URL` | Only when `ANTHROPIC_BASE_URL` is set |

If a computer uses a connection that isn't eligible for the HIPAA configuration, you can use [managed settings](#deploy-managed-settings) to block cloud providers, gateways, and credentials set with `ANTHROPIC_API_KEY`, `ANTHROPIC_AUTH_TOKEN`, or `apiKeyHelper`.
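
For a quick first pass before you open `/status`, this minimal sketch lists which of the environment variables named on this page are set in the current shell. The `list_connection_overrides` helper is hypothetical. It doesn't see `apiKeyHelper`, cloud provider settings, or values set in settings files, so `/status` remains the check to rely on.

```bash
# Hypothetical helper: print the name (never the value) of each exported,
# non-empty variable that can change how Claude Code connects.
list_connection_overrides() {
  local name
  # Assumption: these three names are a partial list, taken from this page.
  for name in ANTHROPIC_BASE_URL ANTHROPIC_AUTH_TOKEN ANTHROPIC_API_KEY; do
    if [ -n "$(printenv "$name")" ]; then
      echo "$name"
    fi
  done
}
```

Printing names only keeps credentials out of terminal scrollback and support tickets.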

### Update Claude Code and Claude Desktop

The HIPAA configuration requires Claude Code v2.1.285 or later and Claude Desktop v2.19675.0 or later. If your organization uses both the terminal and the [Claude Desktop app](/docs/en/desktop), update both.

To read the installed Claude Code version, run this command in a terminal. It's the same in Bash, Zsh, and PowerShell:

```bash
claude --version
```

A supported installation prints `2.1.285 (Claude Code)` or a higher number.
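
To run the comparison in a script, you could use something like this minimal sketch. The `version_at_least` helper is hypothetical, and it assumes the output starts with a three-part number followed by a space, as in `2.1.285 (Claude Code)`.

```bash
# Hypothetical helper: succeed when the version in $1 is at least $2.
version_at_least() {
  # Assumption: the version number is everything before the first space.
  local installed="${1%% *}" minimum="$2" lowest
  # Sort numerically by major, minor, then patch, and keep the lower version.
  lowest=$(printf '%s\n%s\n' "$installed" "$minimum" |
    sort -t. -k1,1n -k2,2n -k3,3n | head -n 1)
  [ "$lowest" = "$minimum" ]
}

# Example:
#   version_at_least "$(claude --version)" 2.1.285 || echo "update Claude Code"
```

The numeric sort matters because a plain text comparison would rank `2.1.99` above `2.1.285`.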

To read the installed Claude Desktop version, see [Check your version](/docs/en/desktop#check-your-version).

#### What developers see on an older version

For organizations with the HIPAA configuration, Anthropic's servers reject requests from versions older than the minimum version. Anthropic raises the minimum version over time.

| App | What a developer sees on an older version |
| :- | :- |
| Claude Code | Each request fails with an [`API Error`](/docs/en/errors#claude-code-does-not-support-this-model) that names the minimum version and the version the developer is on |
| Claude Desktop | An **Update required** dialog that tells the developer to update Claude Desktop to continue using the **Code** tab |

To keep developers on a supported version, [keep Claude Code updated](/docs/en/setup#update-claude-code). For Claude Desktop, see [Update Claude Desktop](https://claude.com/docs/cowork/hipaa-setup#update-claude-desktop).

### Allow network access

Allow the hosts in this table through your proxy and firewall, over HTTPS on port 443. Allow each whole host, not individual paths. Browser sign-in can need more hosts than the table lists.

| Host | Needed for |
| :- | :- |
| `api.anthropic.com` | Claude API requests, telemetry, and the organization policy that tells Claude Code the HIPAA configuration is on |
| `claude.ai`, `claude.com`, `platform.claude.com` | Sign-in and token refresh |
| `sso.claude.com`, `api.workos.com` | Browser sign-in, when your organization uses single sign-on |
| `auth.workos.com` | Browser sign-in, when your identity provider's single sign-on settings use this host |
| `assets-proxy.anthropic.com`, `hcaptcha.com`, `*.hcaptcha.com`, `captcha.claudeusercontent.com`, `challenges.cloudflare.com` | Browser sign-in |
| `downloads.claude.ai` | The native installer and its updates |
| `mcp-proxy.anthropic.com` | [Connectors from claude.ai](/docs/en/mcp#use-mcp-servers-from-claude-ai) |

These pages cover other hosts and proxy certificates:

* **Other install methods and optional features**: [Network access requirements](/docs/en/network-config#network-access-requirements) lists the hosts that npm and Homebrew installs check for updates, and the hosts for features such as plugin installs
* **The Code tab and Cowork**: [Desktop network access requirements](/docs/en/desktop#network-access-requirements) lists the additional hosts Claude Desktop needs
* **Proxies that inspect TLS**: [Custom CA certificates](/docs/en/network-config#custom-ca-certificates) shows how to trust your proxy's certificate

Sessions that go through a corporate HTTPS proxy are still eligible for the HIPAA configuration, as long as the proxy can reach the hosts in the table.
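
To spot a blocked host from a developer's computer, here is a minimal sketch that sends one HTTPS request to each host. The `check_hosts` helper and the 10-second timeout are assumptions, and it needs `curl`, which uses the `HTTPS_PROXY` variable when it's set.

```bash
# Hypothetical helper: report whether each host returns any HTTP response.
check_hosts() {
  local host code
  for host in "$@"; do
    # curl prints 000 when it gets no HTTP response. The timeout is an assumed value.
    code=$(curl -s -o /dev/null -w '%{http_code}' --max-time 10 "https://$host/") || true
    case "$code" in
      '' | 000) echo "unreachable $host" ;;
      *) echo "answered $code $host" ;;
    esac
  done
}

# Example:
#   check_hosts api.anthropic.com claude.ai claude.com platform.claude.com
```

Any status code counts as an answer here, including one from the block page of a proxy that inspects TLS, so review unexpected codes. A wildcard entry such as `*.hcaptcha.com` can't be tested this way.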

### Deploy managed settings

You can use [managed settings](/docs/en/managed-settings) to direct developers to sign in with a Claude Enterprise account, to block cloud providers and gateways, and to set how many days every computer keeps local session data. The settings apply whether or not the HIPAA configuration is in effect.

The settings in this section are a sample that we recommend as a starting point. Your organization is responsible for deciding what its own environment needs and for confirming that its configuration meets those needs.

The following sample sets four keys that you could add to the [managed settings](/docs/en/managed-settings#choose-a-delivery-mechanism) your organization deploys:

```json
{
  "forceLoginMethod": "claudeai",
  "forceLoginOrgUUID": "xxxxxxxx-xxxx-xxxx-xxxx-xxxxxxxxxxxx",
  "allowedProviders": ["anthropic"],
  "cleanupPeriodDays": 30
}
```

For a fuller `managed-settings.json` with sandboxing, a network allowlist, credential protections, and local data retention, see `settings-hipaa.json` and `README-hipaa.md` in the [settings examples repository](https://github.com/anthropics/claude-code/tree/main/examples/settings).

If developers will run cloud sessions, have an Owner set their policy in [server-managed settings](/docs/en/server-managed-settings), because managed settings that you deploy to computers don't reach cloud sessions. Include the keys from your managed settings file.

#### What each key does

The table shows what to set each key to and what Claude Code enforces for it.

| Key | Set it to | What Claude Code enforces |
| :- | :- | :- |
| [`forceLoginMethod`](/docs/en/settings-reference#forceloginmethod) | `"claudeai"` | Claude Code directs developers to claude.ai sign-in instead of Claude Console |
| [`forceLoginOrgUUID`](/docs/en/settings-reference#forceloginorguuid) | Your organization ID, which an [Owner](/docs/en/server-managed-settings#access-control) can copy from [claude.ai admin settings](https://claude.ai/admin-settings/organization) | Claude Code exits at startup when the claude.ai sign-in belongs to another organization |
| [`allowedProviders`](/docs/en/settings-reference#allowedproviders) | `["anthropic"]` | If you set this key in [endpoint-managed settings](/docs/en/managed-settings#choose-a-delivery-mechanism), Claude Code refuses to start on a cloud provider or a gateway |
| [`cleanupPeriodDays`](/docs/en/settings-reference#cleanupperioddays) | The number of days your records policy lets a computer keep session data | Every computer deletes old session data after the same number of days |

> [!WARNING]
>
> Check the `forceLoginOrgUUID` value before you deploy it. If it doesn't match your organization ID, Claude Code exits at startup for every developer who signs in with a claude.ai account.

The HIPAA configuration doesn't limit `cleanupPeriodDays`, so a developer can raise it in their own settings. When you set it in managed settings, Claude Code ignores the developer's value.

With `forceLoginMethod` or `forceLoginOrgUUID` set, Claude Code also refuses sessions that authenticate with `ANTHROPIC_API_KEY`, `ANTHROPIC_AUTH_TOKEN`, or `apiKeyHelper`.
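
Because a wrong `forceLoginOrgUUID` stops Claude Code at startup, it can help to compare the value before you deploy. This minimal sketch uses a hypothetical `org_uuid_matches` helper and assumes the key and its string value sit on one line, as in the sample. It matches text with `sed` and doesn't validate the JSON.

```bash
# Hypothetical helper: succeed when the settings file in $1 sets
# forceLoginOrgUUID to exactly the organization ID in $2.
org_uuid_matches() {
  local file="$1" expected="$2" actual
  # Assumption: the key and its quoted value are on the same line.
  actual=$(sed -n 's/.*"forceLoginOrgUUID"[[:space:]]*:[[:space:]]*"\([^"]*\)".*/\1/p' "$file")
  [ -n "$actual" ] && [ "$actual" = "$expected" ]
}

# Example (ORG_ID is a placeholder for the ID an Owner copied for you):
#   org_uuid_matches managed-settings.json "$ORG_ID" || echo "do not deploy"
```

The check also fails when the key is missing or still holds the sample's placeholder value.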

#### Confirm the settings loaded

On a computer that has the settings, run `claude`, sign in with a Claude Enterprise account, and enter `/status`. The `Setting sources` line lists `Enterprise managed settings` followed by the source in parentheses, such as `(file)`, and the `Allowed providers` line reads `Anthropic API (managed allowedProviders)`. If `Setting sources` doesn't list it, or the `Allowed providers` line is missing, see [Check that a policy is in force](/docs/en/managed-settings#check-that-a-policy-is-in-force).
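
If developers send you a copy of their **Status** tab as a text file, a minimal sketch like this can look for both lines. The `settings_loaded` helper and the file name are hypothetical, and it assumes each value stays on the same line as its label when copied.

```bash
# Hypothetical helper: succeed when copied /status text shows both
# the managed settings source and the managed provider list.
settings_loaded() {
  local status_file="$1"
  # Assumption: a label and its value aren't wrapped onto separate lines.
  grep -q 'Setting sources.*Enterprise managed settings' "$status_file" &&
    grep -q 'Allowed providers.*Anthropic API (managed allowedProviders)' "$status_file"
}

# Example:
#   settings_loaded status.txt || echo "managed settings not confirmed"
```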

#### Sessions the managed settings keys don't block

Even with these keys deployed, some sessions can still run without the HIPAA configuration:

* **Claude Console sign-ins and federation credentials**: [Restrict login to your organization](/docs/en/authentication#restrict-login-to-your-organization) lists what Claude Code checks for each sign-in path and credential.
* **Server-managed settings**: if your organization also uses [server-managed settings](/docs/en/server-managed-settings), have an Owner add the same keys there. [How Claude Code combines managed sources](/docs/en/managed-settings#how-claude-code-combines-managed-sources) explains which source applies.
* **Cloud providers and gateways**: if you set [`allowedProviders`](/docs/en/settings-reference#allowedproviders) only in server-managed settings, a developer can still start Claude Code on a cloud provider or a gateway. To block those sessions, also set it in [endpoint-managed settings](/docs/en/managed-settings#choose-a-delivery-mechanism).
* **Versions older than v2.1.285**: these versions ignore `allowedProviders`, so they can still start on a cloud provider or a gateway. To make v2.1.163 through v2.1.284 refuse to start, you can add [`requiredMinimumVersion`](/docs/en/settings-reference#requiredminimumversion) set to `"2.1.285"` to the same managed settings as the [sample keys](#deploy-managed-settings). Versions before v2.1.163 ignore `requiredMinimumVersion` as well as `allowedProviders`, so [update those computers](#update-claude-code-and-claude-desktop).
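
To show where `requiredMinimumVersion` goes, here is a minimal sketch that prints the four sample keys with it added. The `print_managed_settings` helper is hypothetical, and it doesn't validate its arguments.

```bash
# Hypothetical helper: print the sample managed settings plus a version floor.
# $1 is your organization ID, $2 is the cleanup period as a whole number of days.
print_managed_settings() {
  local org_uuid="$1" days="$2"
  cat <<EOF
{
  "forceLoginMethod": "claudeai",
  "forceLoginOrgUUID": "$org_uuid",
  "allowedProviders": ["anthropic"],
  "cleanupPeriodDays": $days,
  "requiredMinimumVersion": "2.1.285"
}
EOF
}

# Example (ORG_ID is a placeholder; this overwrites an existing file):
#   print_managed_settings "$ORG_ID" 30 > managed-settings.json
```

Generating the keys from one place makes it easier to keep the endpoint-managed and server-managed copies the same.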

To find out whether your BAA covers a session that runs without the HIPAA configuration, see [Unified Claude Coverage for HIPAA customers](https://support.claude.com/en/articles/17318731).

### Restrict Claude Desktop sign-in

If developers use the Code tab of Claude Desktop, also set `forceLoginOrgUUID` in the Claude Desktop policy, as [Restrict sign-in to your organization](/docs/en/desktop#restrict-sign-in-to-your-organization) describes. If you set it only in Claude Code's managed settings, a developer who already uses a Claude API key or Claude Console account in Claude Desktop can keep running Code tab sessions with it.

## Confirm the configuration on a computer

Run this check on one managed computer after the configuration is applied to your organization.

This check confirms local sessions only, and shows the same result under the earlier (local mode) configuration and the unified one. To check whether the unified configuration is applied, see [Check which configuration is applied](#check-which-configuration-is-applied).

**1. Restart Claude Code**

Quit any running session, open a terminal, and run `claude`. A running session that's in use picks up the configuration within about an hour without a restart. When you restart, Claude Code fetches it right away.

**2. Check the startup notice**

Confirm that Claude Code prints `Per your organization's policy, some features are limited · /status for details` when it starts.

**3. Check the footer**

Confirm that a `HIPAA configured` tag appears at the right of the footer, below the prompt. Before v2.1.286, the tag read `HIPAA`.

**4. Run /status**

Enter `/status` at the prompt. Confirm that the **Status** tab lists `HIPAA` on the `Organization configuration` line.

**5. Check Claude Desktop**

Applying the HIPAA configuration can turn the Code tab off for your organization. If developers use the Code tab, ask an Owner to make sure the **Desktop** toggle in [**Organization settings > Claude Code**](https://claude.ai/admin-settings/claude-code) is on. For Cowork, see [Confirm the HIPAA configuration in Claude Desktop](https://claude.com/docs/cowork/hipaa-setup#confirm-the-hipaa-configuration-in-claude-desktop).

Reload Claude Desktop or sign in again. Confirm that the title bar shows a **HIPAA configured** label. On a Mac, open the sidebar to see it.

If `HIPAA` is missing from `/status`, check these causes in order:

1. **The wrong account or connection**: confirm that `/status` shows your organization on the `Organization` line, and shows no `API provider` or `Anthropic base URL` line. [Check how developers sign in and connect](#check-how-developers-sign-in-and-connect) lists which sign-in and connection methods aren't eligible for the configuration.
2. **A blocked policy fetch**: look for an `Organization policy` line in `/status`, which gives the cause. Outside a session, run `claude doctor` and read the same line, which says where Claude Code loaded the policy from or why the policy didn't load. Allow `api.anthropic.com` through your proxy, then restart Claude Code.
3. **The configuration isn't applied yet**: ask the Primary Owner whether they have applied the configuration.
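
The order of these checks can be sketched as a script that reads a copy of the **Status** tab saved to a text file. The `diagnose_status` helper and its messages are hypothetical.

```bash
# Hypothetical helper: print the first cause to investigate.
# $1 is a file with copied /status text, $2 is your organization's name.
diagnose_status() {
  local file="$1" org="$2"
  if grep -q 'Organization configuration.*HIPAA' "$file"; then
    echo "ok"
  elif ! grep 'Organization' "$file" | grep -qF "$org" ||
    grep -Eq 'API provider|Anthropic base URL' "$file"; then
    echo "1: wrong account or connection"
  elif grep -q 'Organization policy' "$file"; then
    echo "2: read the Organization policy line"
  else
    echo "3: ask the Primary Owner"
  fi
}

# Example (both arguments are placeholders):
#   diagnose_status status.txt "Example Health"
```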

## Cloud sessions and Remote Control under the HIPAA configuration

An Owner can turn on cloud sessions, cloud scheduled tasks, and Remote Control once the unified HIPAA configuration is applied to your organization.

### Check which configuration is applied

To find out whether the unified configuration is applied, have an [Owner](/docs/en/server-managed-settings#access-control) open [**Organization settings > Data and privacy**](https://claude.ai/admin-settings/data-privacy-controls) and look below the **HIPAA configuration** row:

* **A "Unified HIPAA configuration" row with a check mark and no button**: it's applied.
* **A row whose title ends in "HIPAA configuration", with an "Apply" button**: it isn't applied yet. Only the Primary Owner can apply it, and you can't undo it. If the button is grayed out for the Primary Owner, have them hover over it to see why.
* **A button that says only "Apply HIPAA configuration"**: the unified configuration isn't applied, and clicking the button doesn't apply it. Contact your Anthropic account team, or [Anthropic Support](https://support.claude.com) if you don't have one.
* **None of these**: ask your account team or Anthropic Support whether it's applied.

### What applying the unified configuration changes

Applying the configuration can turn off cloud sessions, cloud scheduled tasks, and Remote Control. Any that were already on and available to your members can stay on. After the configuration is applied, check all three toggles and turn off any that your policies don't allow:

* **Cloud sessions** and **Remote Control**: at [**Organization settings > Claude Code**](https://claude.ai/admin-settings/claude-code)
* **Scheduled tasks**: at [**Organization settings > Capabilities > Automation**](https://claude.ai/admin-settings/capabilities)

Applying the configuration also changes GitHub and network access:

* **GitHub**: the built-in GitHub integration turns off at [**Organization settings > Connectors**](https://claude.ai/admin-settings/connectors), so developers can't connect a github.com account. Cloud sessions and cloud scheduled tasks can still clone and fetch with an account that a developer connected before you applied the configuration. They can also push to non-public repositories in your organization's [linked GitHub accounts](/docs/en/admin-setup#connected-github-accounts) if the [Claude GitHub App](https://github.com/apps/claude) has access to them.
* **Network egress**: network egress turns off unless an Owner accepted its terms and that acceptance is on record. If it stayed on, review the rows under **Allow network egress** at [**Organization settings > Capabilities**](https://claude.ai/admin-settings/capabilities), because sessions in personal environments use them.

Sessions and scheduled runs that start before, or just after, the configuration is applied aren't stopped, and they can keep their earlier network access.

> [!WARNING]
>
> If your organization has [Zero Data Retention](/docs/en/zero-data-retention) for Claude Code, applying the unified HIPAA configuration also ends it, and you can't undo this.

### Turn on cloud sessions and Remote Control

Wait at least 1 hour after the configuration is applied, then work through the steps in this section in order with an Owner. Turn on only what your policies allow. During the wait, the **Unified HIPAA configuration** row on the **Data and privacy** page shows when the hour ends.

If your organization has Zero Data Retention for Claude Code, Anthropic turns it off automatically, usually about an hour after the configuration is applied. Until then, cloud sessions, cloud scheduled tasks, and Remote Control stay unavailable, and the row shows **Cloud features aren't available yet** instead of an end time. Start the steps once that message is gone. Contact your Anthropic account team if it's still there a day after the configuration is applied.

#### Turn on feature toggles

[After the wait](#turn-on-cloud-sessions-and-remote-control), have an Owner go to [**Organization settings > Claude Code**](https://claude.ai/admin-settings/claude-code) and turn on **Cloud sessions**. If you want **Remote Control**, turn it on next. It needs cloud sessions on.

#### Decide on GitHub and network access

Review your own network policy before you decide on GitHub and network access. Both can open an outbound path from cloud sessions, and your BAA doesn't cover data that leaves through them. If you leave GitHub off, sessions can [still use GitHub accounts that developers connected before you applied the configuration](#what-applying-the-unified-configuration-changes). Skip any of the next four steps that you don't need.

**1. Check network egress that stayed on**

If **Allow network egress** stayed on at [**Organization settings > Capabilities**](https://claude.ai/admin-settings/capabilities), turn it off or change the rows you no longer want. Those rows apply to sessions in personal environments and to code execution in chat and Cowork.

**2. If you want GitHub, turn it back on**

If developers need to connect a github.com account, turn GitHub back on at [**Organization settings > Connectors**](https://claude.ai/admin-settings/connectors) and accept the notice.

**3. If sessions push, link your GitHub organization**

To let sessions push to a GitHub organization that isn't linked yet, link it at [**Organization settings > Git providers**](https://claude.ai/admin-settings/source-control) while GitHub is turned on under **Connectors**. Whoever makes the link must be an owner of that GitHub organization. The GitHub organization needs the Claude GitHub App installed, with access to each repository that sessions push to.

**4. If sessions need more domains, allow them**

If cloud sessions need a domain, such as a package registry, have an Owner follow [Network access with the unified HIPAA configuration](/docs/en/cloud-environments#network-access-with-the-unified-hipaa-configuration).

#### Add permissions to custom roles

If your organization uses [custom roles](https://support.claude.com/en/articles/13930452), add the permissions at [**Organization settings > Roles**](https://claude.ai/admin-settings/roles), so that members with those roles can use the features. Remote Control needs both the cloud sessions permission and the **Claude Code remote control** permission. Scheduled tasks have their own permission.

#### Decide on scheduled tasks

While the **Scheduled tasks** toggle is on, developers' cloud scheduled tasks run, even with **Cloud sessions** off. Any task that came due while the toggle was off runs once, between a few seconds and about an hour after you turn it on.

Set the **Scheduled tasks** toggle at [**Organization settings > Capabilities > Automation**](https://claude.ai/admin-settings/capabilities):

* **If you want [cloud scheduled tasks](/docs/en/routines)**: turn it on
* **Otherwise**: make sure it's off

If the **Scheduled tasks** toggle is on, ask developers right away to [review their cloud scheduled tasks](/docs/en/routines#edit-and-control-scheduled-tasks), and to pause or delete any they no longer want. Each developer sees only their own tasks, and only while the toggle is on. On the web, the task list also needs **Cloud sessions** on.
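
The three toggles interact, so this minimal sketch restates the rules from this section for a planned combination. The `review_toggles` helper, its `on` and `off` arguments, and its messages are hypothetical. It doesn't read or change your organization settings.

```bash
# Hypothetical helper: print what to expect from a planned set of toggles.
# Arguments, each "on" or "off": Cloud sessions, Remote Control, Scheduled tasks.
review_toggles() {
  local cloud="$1" remote="$2" scheduled="$3"
  if [ "$remote" = on ] && [ "$cloud" != on ]; then
    echo "Remote Control needs Cloud sessions on"
  fi
  if [ "$scheduled" = on ]; then
    # Scheduled tasks run whether or not Cloud sessions is on.
    echo "cloud scheduled tasks run"
    if [ "$cloud" != on ]; then
      echo "the task list is unavailable on the web"
    fi
  fi
}

# Example:
#   review_toggles off off on
```

The example combination deserves attention, because tasks run while developers can't review them on the web.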

#### Update managed settings and restart Claude Code

To allow Remote Control, remove [`disableRemoteControl`](/docs/en/settings-reference#disableremotecontrol) from your managed settings if it's set to `true` there, as it is in the [`settings-hipaa.json` example](https://github.com/anthropics/claude-code/tree/main/examples/settings). If you copied the key into server-managed settings, remove it there too.
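
To check a settings file for the key, you could use a minimal sketch like this one. The `remote_control_blocked` helper is hypothetical, it assumes the key and its value are on one line, and it reads only the file you pass, not server-managed settings.

```bash
# Hypothetical helper: succeed when the file sets disableRemoteControl to true.
remote_control_blocked() {
  # Assumption: the key and its value are on the same line.
  grep -Eq '"disableRemoteControl"[[:space:]]*:[[:space:]]*true' "$1"
}

# Example:
#   remote_control_blocked managed-settings.json && echo "remove disableRemoteControl"
```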

When you finish, ask developers to restart Claude Code so it picks up the changes.

### What developers see in cloud sessions

These limits apply even after an Owner turns cloud sessions on:

| What a developer notices | Why |
| :- | :- |
| A push to a github.com repository is refused | The repository is public, or no Claude GitHub App installation that your organization linked under **Git providers** covers it |
| A cloud session can't reach a domain | An Owner sets which domains cloud sessions can reach. [Ask an Owner to allow the domain](/docs/en/cloud-environments#network-access-with-the-unified-hipaa-configuration) by its exact name. Cloud sessions skip wildcard entries and internal names, such as names ending in `.internal` or `.local` |
| `claude --cloud` refuses to upload a local repository | Uploading a local repository is off. To start the session from GitHub instead, the developer [connects GitHub](/docs/en/web-quickstart#connect-github) if they haven't already, which needs an Owner to [turn GitHub on](#decide-on-github-and-network-access). The developer then has the Claude GitHub App installed on the repository and pushes the branch |
| `/web-setup` is unavailable | Quick setup is off. Developers connect GitHub in the browser instead |
| The WebFetch tool is unavailable | WebFetch is off in cloud sessions too |
| [`/big-bets`](/docs/en/claude-code-on-the-web#big-bets), [Code Review](/docs/en/code-review), [ultrareview](/docs/en/ultrareview), and [self-hosted environments](/docs/en/self-hosted-environments) are unavailable | No setting turns them on |
| A cloud session can't be shared | Session sharing is off until an Owner turns on **Share cloud sessions** at [**Organization settings > Data and privacy**](https://claude.ai/admin-settings/data-privacy-controls) |
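
Before you ask an Owner to allow a domain, a minimal sketch like this can flag entries that cloud sessions would skip. The `check_domain` helper and the sample names are hypothetical. It knows only the two internal suffixes named in the table, and cloud sessions might skip other internal names too.

```bash
# Hypothetical helper: classify one requested domain entry.
check_domain() {
  case "$1" in
    # Any entry that contains a literal asterisk is a wildcard.
    *'*'*) echo "skipped (wildcard): $1" ;;
    # Assumption: a partial list of internal suffixes.
    *.internal | *.local) echo "skipped (internal name): $1" ;;
    *) echo "candidate: $1" ;;
  esac
}

# Example (quote wildcards so the shell doesn't expand them):
#   check_domain '*.example.com'
#   check_domain registry.example.com
```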

## What developers see in Claude Code

With the HIPAA configuration applied, some Claude Code features are off or behave differently in the terminal. The table lists the changes developers are most likely to ask you about. For the earlier configuration, the [HIPAA feature availability table](https://support.claude.com/en/articles/8114513-business-associate-agreements-baa-for-commercial-customers) lists Claude Code and Cowork features, including the ones an Owner can turn back on. For the unified one, see [Unified Claude Coverage for HIPAA customers](https://support.claude.com/en/articles/17318731).

| What a developer notices | Why |
| :- | :- |
| The WebFetch tool is unavailable | WebFetch is off. Web search still works |
| `--cloud`, `/teleport`, and [Remote Control](/docs/en/remote-control) are refused | [Cloud sessions](/docs/en/claude-code-on-the-web) and Remote Control are off. An Owner can turn them on once the [unified HIPAA configuration](#cloud-sessions-and-remote-control-under-the-hipaa-configuration) is applied |
| `/feedback` and `/bug` are unavailable | Feedback submission is off |
| Claude can't publish an [artifact](/docs/en/artifacts) | Artifact publishing is off |
| An MCP server or hook that reads `ANTHROPIC_API_KEY` stops authenticating | Claude Code [removes Anthropic credentials](#anthropic-credentials-in-commands-hooks-and-mcp-servers) from the processes it starts |
| Restrictions remain after `/login` to a different organization | The HIPAA status lasts until Claude Code restarts |

### Anthropic credentials in commands, hooks, and MCP servers

With the HIPAA configuration applied, Claude Code removes the credentials it uses to reach Anthropic, such as `ANTHROPIC_API_KEY` and `ANTHROPIC_AUTH_TOKEN`, from the environment of the shell commands, hooks, and MCP servers it starts.

The HIPAA configuration doesn't remove cloud provider or GitHub credentials, so a command that pushes to GitHub or calls another service still works with that developer's access. Your BAA with Anthropic doesn't cover the data that such a command sends to those services. See the [Implementation Guide](https://trust.anthropic.com/resources?s=l1wrssd9hsbi4gak0tp5a6&name=%5Banthropic%5D-hipaa-ready-offering-implementation-guide) for the full list of Eligible Services.
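
To find hooks or MCP servers that depend on these variables before the configuration is applied, you can approximate the change with `env -u`. This is a minimal sketch, not how Claude Code implements it. The `without_anthropic_credentials` helper and the hook path are hypothetical, and Claude Code might remove more than the two variables shown.

```bash
# Hypothetical helper: run a command with two Anthropic credentials removed
# from its environment. Every other variable passes through unchanged.
without_anthropic_credentials() {
  # Assumption: a partial list, limited to the variables named on this page.
  env -u ANTHROPIC_API_KEY -u ANTHROPIC_AUTH_TOKEN "$@"
}

# Example (the script path is a placeholder):
#   without_anthropic_credentials ./hooks/my-hook.sh
```

If the program works normally but fails through this helper, expect it to stop authenticating once the configuration is applied.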

## Restrict what Claude Code can reach from a developer's computer

By default, programs that Claude Code starts on a developer's computer can reach the same files and services the developer can.

These programs include:

* Shell commands that Claude runs
* Hooks and local MCP servers, including ones that come from a plugin
* Programs that a [mod](/docs/en/plugins/mods/overview) starts

Those programs keep the developer's access when you [block a connector](/docs/en/mcp#organization-controls-on-connector-tools) and while [WebFetch is off](/docs/en/tools-reference#webfetch-availability). For example, after you block the Slack connector, Claude can't use that connector, but a shell command or hook can still connect to Slack.

To limit what runs and which hosts shell commands can connect to, set these restrictions in [managed settings](#deploy-managed-settings):

| To restrict | Setting |
| :- | :- |
| Which commands Claude runs | [Permission rules](/docs/en/permissions#managed-settings) |
| Which hosts sandboxed shell commands connect to | [Required Bash sandboxing](/docs/en/sandbox-admin-config#enforce-sandboxing-with-managed-settings), with a [locked list of allowed hosts](/docs/en/sandbox-admin-config#keep-developers-from-widening-the-policy) |
| Hooks and mods that developers and their plugins add | The [`allowManagedHooksOnly`](/docs/en/settings-reference#allowmanagedhooksonly) key. Check [what still runs](/docs/en/settings-reference#what-runs-under-allowmanagedhooksonly) when it's set |
| Which MCP servers load | [Managed MCP configuration](/docs/en/managed-mcp), such as an allowlist of servers |
| Where developers install plugins from | [Marketplace allowlist or blocklist](/docs/en/plugins/org#restrict-what-users-can-install) |
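The restrictions in the table can be combined in one managed settings file. This sketch prints a draft for review and isn't a complete HIPAA policy. Only `allowManagedHooksOnly` comes from the table. The other key names and value shapes are assumptions to check against the linked pages, and the helper name, host, server name, and deny rule are hypothetical.

```bash theme={null}
# Hypothetical helper: print a draft of managed settings as JSON.
# Assumption: every key except allowManagedHooksOnly needs checking against
# the settings reference for your Claude Code version.
# Hypothetical values: the deny rule, git.example.com, and example-internal.
print_settings_draft() {
  cat <<'EOF'
{
  "permissions": {
    "deny": ["Bash(git push *)"]
  },
  "sandbox": {
    "enabled": true,
    "allowUnsandboxedCommands": false,
    "network": {
      "allowedDomains": ["git.example.com"],
      "allowManagedDomainsOnly": true
    }
  },
  "allowManagedHooksOnly": true,
  "allowedMcpServers": [{ "serverName": "example-internal" }],
  "strictKnownMarketplaces": []
}
EOF
}

print_settings_draft
```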

Blocking a connector or requiring the sandbox leaves gaps such as these:

* **Plugins with their own MCP server**: blocking a connector doesn't block a plugin that includes its own server for the same service. To block those, [restrict MCP servers](/docs/en/managed-mcp#policy-based-control-with-allowlists-and-denylists) in the managed settings you install on each computer.
* **Programs outside the sandbox**: hooks, local MCP servers, and mods [run outside the sandbox](/docs/en/sandbox-reference#what-runs-outside-the-sandbox), and by default developers can exclude commands from it. Bash sandboxing [isn't a security boundary](/docs/en/sandboxing).

To limit anything else that runs on a developer's computer, use your device management and firewall tools.

## Manage local session data

Claude Code (local mode) and Cowork (local mode) store session data on each developer's computer. Securing and deleting that data is your organization's responsibility.

This section covers data on computers only. Cloud sessions are stored on Anthropic's servers. [Remote Control transcripts](/docs/en/remote-control) are stored both on Anthropic's servers and on the computer. See [Data usage](/docs/en/data-usage).

### Claude Code data

[Application data](/docs/en/claude-directory#application-data) lists what Claude Code (local mode) stores on a computer, what its retention sweep deletes after `cleanupPeriodDays`, and what stays until someone deletes it. The same page states what differs in an organization with the HIPAA configuration applied.

The retention sweep runs only when someone starts Claude Code, so a computer where nobody starts it keeps its data.
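To spot a computer where the sweep hasn't run, you can look for transcripts older than the retention period. This is a minimal, read-only sketch. It assumes transcripts are `.jsonl` files and that modification time approximates the age the sweep uses. The `list_stale_transcripts` helper is hypothetical, and `30` is a placeholder for your `cleanupPeriodDays` value.

```bash theme={null}
# Hypothetical helper: list .jsonl files last modified more than N whole days ago.
# Assumption: modification time approximates the age the sweep uses.
list_stale_transcripts() {
  [ -d "$1" ] || return 0
  find "$1" -type f -name '*.jsonl' -mtime +"$2"
}

# Assumption: 30 is a placeholder for your cleanupPeriodDays value.
list_stale_transcripts "$HOME/.claude/projects" 30
```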

### Code tab data

The Code tab stores data in these places:

* **Transcripts**: in `~/.claude/projects/`, alongside terminal transcripts. [Cleaned up automatically](/docs/en/claude-directory#cleaned-up-automatically) states when the retention sweep deletes them.
* **The Claude Desktop data folder**: `~/Library/Application Support/Claude` on macOS. On Windows, check all of these folders, because Claude Desktop can leave an older copy behind when it moves its data to another folder:

  * `%APPDATA%\Claude`
  * `%LOCALAPPDATA%\Claude-Data`, including the folders inside it
  * `LocalCache\Roaming\Claude` and `LocalCache\Local\Claude-Data` in `%LOCALAPPDATA%\Packages\Claude_pzs8sxrjxfjjc`, for the installer downloaded from Anthropic
  * `LocalCache\Roaming\Claude` and `LocalCache\Local\Claude-Data` in `%LOCALAPPDATA%\Packages\AnthropicPBC.Claude_fnn82j28hfe8t`, for the Microsoft Store

  With the HIPAA configuration applied, Claude Desktop can delete local Code tab sessions that have been inactive for longer than `cleanupPeriodDays`, including starred ones. It deletes them only while it's running, online, and signed in to your organization as the developer who owns them.
* **Worktrees**: usually in `<project-root>/.claude/worktrees/` or the folder in the [**Worktree location**](/docs/en/desktop#run-a-session-in-its-own-worktree) setting. Check these folders, because Claude Desktop can leave a deleted session's worktree behind. For example, this can happen if the worktree has uncommitted changes, is locked, or can't be removed.

On Windows, `~` means `%USERPROFILE%`.
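These locations can be inventoried with a read-only script. This is a minimal sketch that assumes Git Bash on Windows, where `APPDATA` and `LOCALAPPDATA` are available as shell variables. The helper names are hypothetical, and `$HOME/src` is a placeholder for the folder that holds the developer's projects.

```bash theme={null}
# Hypothetical helper: print each argument that is an existing folder.
print_existing() {
  for dir in "$@"; do
    if [ -d "$dir" ]; then printf '%s\n' "$dir"; fi
  done
}

# Hypothetical helper: list the transcript and Claude Desktop data folders.
list_code_tab_data() {
  print_existing "$HOME/.claude/projects" \
    "$HOME/Library/Application Support/Claude"
  # Assumption: Git Bash on Windows sets these variables; other shells skip them.
  if [ -n "${APPDATA:-}" ]; then
    print_existing "$APPDATA/Claude"
  fi
  if [ -n "${LOCALAPPDATA:-}" ]; then
    print_existing "$LOCALAPPDATA/Claude-Data"
    for pkg in Claude_pzs8sxrjxfjjc AnthropicPBC.Claude_fnn82j28hfe8t; do
      cache="$LOCALAPPDATA/Packages/$pkg/LocalCache"
      print_existing "$cache/Roaming/Claude" "$cache/Local/Claude-Data"
    done
  fi
}

# Hypothetical helper: list folders directly inside any .claude/worktrees folder.
list_worktrees() {
  [ -d "$1" ] || return 0
  find "$1" -type d -path '*/.claude/worktrees/*' -prune -print
}

list_code_tab_data
# Assumption: $HOME/src is a placeholder for the developer's projects folder.
list_worktrees "$HOME/src"
```

The sketch doesn't read the **Worktree location** setting, so check that folder separately if it's set.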

When Claude Desktop deletes inactive local sessions, it leaves [SSH sessions](/docs/en/desktop-ssh) in the developer's session list, with their titles, folder paths, and branch names, until the developer deletes them. Unsent messages and copies of the conversations can stay on the developer's computer even after that. To find what's left, check the Claude Desktop data folder and the folders in `~/.claude/projects/` whose names start with `ssh-`.
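A minimal, read-only sketch of the `ssh-` folder check follows. The `list_ssh_folders` helper is hypothetical, and it assumes a `find` that supports `-mindepth` and `-maxdepth`, such as the GNU and macOS versions.

```bash theme={null}
# Hypothetical helper: list top-level folders whose names start with "ssh-".
# Assumption: find supports -mindepth and -maxdepth.
list_ssh_folders() {
  [ -d "$1" ] || return 0
  find "$1" -mindepth 1 -maxdepth 1 -type d -name 'ssh-*'
}

list_ssh_folders "$HOME/.claude/projects"
```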

### Cowork data

[Manage Cowork data on each computer](https://claude.com/docs/cowork/hipaa-setup#manage-cowork-data-on-each-computer) lists where Cowork (local mode) stores data and what Claude Desktop deletes.

### Delete session data right away

If your organization needs a developer's session data removed before the [retention sweep](#claude-code-data) deletes it, you can remove most of it with the [`claude purge`](/docs/en/claude-directory#clear-local-data) command.

The purge deletes the following data:

* Transcripts and auto memory in `~/.claude/projects/`
* Entries in the `tasks/`, `debug/`, and `file-history/` folders in `~/.claude/`
* Prompt history in `~/.claude/history.jsonl`
* Project entries in `~/.claude.json`

Before you purge, sign in to the computer as that developer, quit Claude Desktop completely, and exit every Claude Code session running in a terminal or editor. If a session stays open in a terminal, any new prompts typed in it are saved after the purge.

In each environment where the developer uses Claude Code, such as Windows and WSL, run these commands to stop [background sessions](/docs/en/agent-view#manage-sessions-from-the-shell) and then purge the data:

```bash theme={null}
claude daemon stop --any
claude purge --all --yes
```

To see the deletion plan and confirm it first, omit the `--yes` flag.

> [!NOTE]
>
> The `claude purge` command requires Claude Code v2.1.288 or later. On v2.1.126 through v2.1.287, run `claude project purge --all --yes` as the second command.
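If your computers run different versions, a script can pick the matching command. This is a minimal sketch that prints the command instead of running it. The helper names are hypothetical, and it assumes the first word of the `claude --version` output is a `major.minor.patch` number.

```bash theme={null}
# Hypothetical helper: succeed if version $1 is at least version $2.
version_ge() {
  awk -v a="$1" -v b="$2" 'BEGIN {
    split(a, x, /[.]/)
    split(b, y, /[.]/)
    for (i = 1; i <= 3; i++) {
      if (x[i] + 0 > y[i] + 0) exit 0
      if (x[i] + 0 < y[i] + 0) exit 1
    }
    exit 0
  }'
}

# Hypothetical helper: print the purge command for a given version.
purge_command() {
  if version_ge "$1" 2.1.288; then
    echo "claude purge --all --yes"
  elif version_ge "$1" 2.1.126; then
    echo "claude project purge --all --yes"
  else
    echo "No purge command is listed for version $1" >&2
    return 1
  fi
}

# Assumption: the version number is the first word of the output.
if command -v claude >/dev/null 2>&1; then
  purge_command "$(claude --version | awk '{ print $1; exit }')"
fi
```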

The purge leaves other data that can contain session content, so check these places too:

* **Background session folders in `~/.claude/jobs/`**: run [`claude rm <id>`](/docs/en/agent-view#manage-sessions-from-the-shell) for each session, where `<id>` is the folder's name. If Claude Code [refuses to delete the session](/docs/en/agent-view#delete-a-session-after-claude-code-refuses), its folder remains.
* **The Claude Desktop data folder and Cowork data**: see [Code tab data](#code-tab-data) and [Cowork data](#cowork-data) for their locations.
* **Other paths, such as pasted text in `~/.claude/paste-cache/`**: [Clear local data](/docs/en/claude-directory#clear-local-data) lists the paths you can delete yourself.
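The background session step can be sketched as a loop that runs `claude rm` for each folder and reports the ones that remain. The `remove_background_sessions` helper is hypothetical, and it assumes every folder in `~/.claude/jobs/` is a session folder.

```bash theme={null}
# Hypothetical helper: run "claude rm" for each folder in the given directory.
# Assumption: every subfolder is a background session named after its ID.
remove_background_sessions() {
  for dir in "$1"/*/; do
    [ -d "$dir" ] || continue        # skip the literal pattern if nothing matches
    id=$(basename "$dir")
    claude rm "$id" || true          # keep going if one deletion fails
    if [ -d "$dir" ]; then
      printf 'still present: %s\n' "$id"
    fi
  done
}
```

The block only defines the function, because calling it deletes data. To run it, call `remove_background_sessions "$HOME/.claude/jobs"` in Bash, then follow up on each session it reports as still present.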

To clear a computer completely, for example before you reassign it, [wipe it](#offboard-a-developer).

### Offboard a developer

Removing a developer's seat or account deletes nothing on their computer, and `/logout` doesn't delete session data either. To remove all local session data, wipe the computer with your device management tool.

## Related resources

* [Set up Cowork (local mode) for a HIPAA-ready organization](https://claude.com/docs/cowork/hipaa-setup)
* [Deploy managed settings](/docs/en/managed-settings)
* [HIPAA settings example](https://github.com/anthropics/claude-code/tree/main/examples/settings)
* [Enterprise network configuration](/docs/en/network-config)
* [Zero data retention](/docs/en/zero-data-retention)
* [Legal and compliance](/docs/en/legal-and-compliance)
* [Data usage](/docs/en/data-usage)