# Other LLM gateways
Source: https://code.claude.com/docs/en/llm-gateway

Route Claude Code through an LLM gateway your organization already runs. Topics include connecting Claude Code to a gateway, rolling one out for your organization, and what Claude Code sends to a gateway.

This section covers using a gateway product your organization already runs, rather than [Claude apps gateway](/docs/en/claude-apps-gateway). For what a gateway is, how it sits between Claude Code and your provider, and how to choose between Claude apps gateway and another product, see the [gateway overview](/docs/en/gateways).

> [!NOTE]
>
> * If you're a developer connecting to an existing gateway: [connect Claude Code to your gateway](/docs/en/llm-gateway-connect)
> * If you're an admin rolling out a gateway for your organization: [deploy and distribute a gateway](/docs/en/llm-gateway-rollout)
> * If you're configuring a gateway product: read the [gateway compatibility guide](/docs/en/llm-gateway-protocol)

Any gateway that exposes a [supported API format](/docs/en/llm-gateway-protocol#api-formats) works. Anthropic doesn't endorse, maintain, or audit third-party gateway products, and doesn't support routing Claude Code to non-Claude models through any gateway. Deploy the gateway following its own documentation, then complete the Claude Code side with the [rollout steps below](#roll-out-a-gateway).

## What a gateway provides

A gateway gives your organization one place to manage:

* **Credentials**: the provider key stays server-side; developers hold gateway credentials instead
* **Usage tracking**: attribute usage by developer or team, regardless of which provider serves the request
* **Cost controls**: enforce budgets and rate limits centrally
* **Audit logging**: log every model request for compliance
* **Provider switching**: change the provider in gateway configuration, without touching developer machines

All of these except provider switching apply whether the upstream is Anthropic's API or a [cloud provider](/docs/en/third-party-integrations). Provider switching without reconfiguring developer machines also depends on the gateway exposing a single [Anthropic-format endpoint](/docs/en/llm-gateway-protocol#api-formats) regardless of upstream. A gateway that exposes a provider's own format ties the client configuration to that provider and changes [what Claude Code sends and which defaults it applies](/docs/en/llm-gateway-protocol#how-the-connection-method-changes-client-behavior).
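
The dependency on endpoint format can be modeled with a minimal sketch. The gateway URL, function names, and upstream labels are hypothetical, and the model tracks only the endpoint variable; a real provider-format setup may need other settings too.

```python
GATEWAY_URL = "https://gateway.example.com"  # hypothetical gateway address

# Assumption: in a provider's own format, each upstream has its own endpoint variable.
NATIVE_VARIABLES = {
    "anthropic": "ANTHROPIC_BASE_URL",
    "bedrock": "ANTHROPIC_BEDROCK_BASE_URL",
}


def client_env(upstream: str, anthropic_format: bool) -> dict[str, str]:
    """Return the endpoint variable a developer machine needs (simplified model)."""
    if anthropic_format:
        # One Anthropic-format endpoint: the client never names the upstream.
        return {"ANTHROPIC_BASE_URL": GATEWAY_URL}
    # Provider-native format: the variable depends on the upstream.
    return {NATIVE_VARIABLES[upstream]: GATEWAY_URL}


def switch_touches_clients(old: str, new: str, anthropic_format: bool) -> bool:
    """Report whether changing the upstream changes the client configuration."""
    return client_env(old, anthropic_format) != client_env(new, anthropic_format)


print(switch_touches_clients("anthropic", "bedrock", anthropic_format=True))   # False
print(switch_touches_clients("anthropic", "bedrock", anthropic_format=False))  # True
```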

The tradeoff is that the gateway becomes infrastructure your organization operates. Claude Code adds capabilities with each release, and a gateway that doesn't forward them breaks the corresponding features, so keep the gateway product updated as Claude Code evolves. The [gateway compatibility guide](/docs/en/llm-gateway-protocol) covers what to forward.
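
One way a gateway can fall behind is by filtering the comma-separated `anthropic-beta` header against a fixed list. This sketch contrasts that with passing the header through; the capability names `feature-a` and `feature-b` and both functions are hypothetical, not real capabilities or gateway APIs.

```python
# Hypothetical: the capability values the gateway knew about when it was deployed.
KNOWN_BETAS = {"feature-a"}


def filter_known(headers: dict[str, str]) -> dict[str, str]:
    """Keep only the anthropic-beta values on the fixed list, dropping newer ones."""
    betas = [value.strip() for value in headers.get("anthropic-beta", "").split(",")]
    kept = [value for value in betas if value in KNOWN_BETAS]
    return {**headers, "anthropic-beta": ",".join(kept)}


def pass_through(headers: dict[str, str]) -> dict[str, str]:
    """Forward a copy of the headers unchanged."""
    return dict(headers)


# Hypothetical request from a newer client that adds a second capability.
incoming = {"anthropic-beta": "feature-a,feature-b"}

print(filter_known(incoming)["anthropic-beta"])  # feature-a
print(pass_through(incoming)["anthropic-beta"])  # feature-a,feature-b
```

The filtering version raises no error at the gateway; the newer capability never reaches the upstream.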

## Roll out a gateway

When you're ready to roll out an LLM gateway to your organization, the sequence is the same whichever gateway product you choose:

1. Deploy the gateway and give it your provider credential, so it can authenticate the requests it forwards.
2. Issue each developer a gateway credential, so usage is attributed to the developer and offboarding revokes one credential.
3. Distribute the base URL and a credential through a [managed settings file](/docs/en/managed-settings#delivery-mechanisms) and your secrets tooling. If you don't have settings distribution in place, developers follow the [connect page](/docs/en/llm-gateway-connect) to set the variables themselves.
4. Have each developer [check for the configuration in Claude Code](/docs/en/llm-gateway-connect#check-for-an-existing-configuration), so distribution problems surface before developers depend on the gateway.
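
Steps 2 and 3 can be sketched as follows. `CredentialStore` is a hypothetical in-memory stand-in for whatever credential issuing your gateway product provides, and the gateway URL, helper script path, and developer names are placeholders.

```python
import json
import secrets
from typing import Optional


class CredentialStore:
    """Hypothetical stand-in for a gateway's per-developer credentials."""

    def __init__(self) -> None:
        self._owners: dict[str, str] = {}  # credential -> developer

    def issue(self, developer: str) -> str:
        """Create a random credential and record who owns it."""
        token = secrets.token_urlsafe(32)
        self._owners[token] = developer
        return token

    def owner(self, token: str) -> Optional[str]:
        """Attribute a request to a developer, or return None if unrecognized."""
        return self._owners.get(token)

    def offboard(self, developer: str) -> None:
        """Revoke this developer's credentials and leave the others intact."""
        self._owners = {t: d for t, d in self._owners.items() if d != developer}


# Step 2: one credential per developer (placeholder names).
store = CredentialStore()
alice_token = store.issue("alice")
bob_token = store.issue("bob")
store.offboard("bob")
print(store.owner(alice_token), store.owner(bob_token))  # alice None

# Step 3: shared settings. Assumption: the placeholder helper script fetches
# the developer's credential from your secrets tooling.
managed_settings = {
    "env": {"ANTHROPIC_BASE_URL": "https://gateway.example.com"},
    "apiKeyHelper": "/usr/local/bin/get-gateway-credential",
}
print(json.dumps(managed_settings, indent=2))
```

Keeping the credential out of the shared file lets every machine receive identical settings while each developer still authenticates individually.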

[Roll out an LLM gateway for your organization](/docs/en/llm-gateway-rollout) walks through each step and shows the configuration files to distribute. The gateway is one part of organization setup; for policy enforcement, usage visibility, and data handling decisions, see [Set up Claude Code for your organization](/docs/en/admin-setup).

## Keep sessions on your gateway

To keep a managed machine's local sessions on the gateway at `ANTHROPIC_BASE_URL`, set both of these in your [managed settings file](/docs/en/managed-settings#delivery-mechanisms):

* The [`allowedProviders`](/docs/en/settings-reference#allowedproviders) key, set to `["customEndpoint"]`
* The gateway's `ANTHROPIC_BASE_URL`, in the file's `env` block

Claude Code then either sends a local session's model requests to that URL or refuses the session. This requires Claude Code v2.1.285 or later.
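
A minimal sketch that builds both settings and checks them together before distribution. The gateway URL is a placeholder, and `pins_to_gateway` is a hypothetical pre-deployment check, not part of Claude Code.

```python
import json

managed_settings = {
    "allowedProviders": ["customEndpoint"],
    # Placeholder URL: replace with your gateway's address.
    "env": {"ANTHROPIC_BASE_URL": "https://gateway.example.com"},
}


def pins_to_gateway(settings: dict) -> bool:
    """Hypothetical check: both the provider list and the base URL must be set."""
    only_gateway = settings.get("allowedProviders") == ["customEndpoint"]
    has_url = bool(settings.get("env", {}).get("ANTHROPIC_BASE_URL"))
    return only_gateway and has_url


print(json.dumps(managed_settings, indent=2))
print(pins_to_gateway(managed_settings))                          # True
print(pins_to_gateway({"allowedProviders": ["customEndpoint"]}))  # False
```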

If you use a provider-specific endpoint variable such as `ANTHROPIC_BEDROCK_BASE_URL`, see the [`allowedProviders` entry](/docs/en/settings-reference#allowedproviders) for which variable to set in managed settings.

> [!NOTE]
>
> With Desktop signed in to claude.ai, a Cowork session [running directly on the user's machine](/docs/en/managed-settings#where-and-when-a-policy-applies) counts as [`"anthropic"`](/docs/en/settings-reference#allowedproviders). If you omit `"anthropic"` from `allowedProviders` in an MDM policy or managed settings file, that session is refused. If you include it, the list also allows sessions that go directly to Anthropic instead of through the gateway.
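
The note's tradeoff can be sketched as a membership test on `allowedProviders`, with the gateway's `ANTHROPIC_BASE_URL` pinned in the managed `env` block, as `"customEndpoint"` requires. The session labels and function are hypothetical, not Claude Code's implementation.

```python
# Hypothetical session labels mapped to the provider value each one counts as.
SESSION_PROVIDERS = {
    "gateway session": "customEndpoint",
    "local Cowork session": "anthropic",
    "direct Anthropic session": "anthropic",
}


def allowed_sessions(allowed_providers: list[str]) -> list[str]:
    """Return the sessions whose provider is on the list."""
    return [s for s, p in SESSION_PROVIDERS.items() if p in allowed_providers]


print(allowed_sessions(["customEndpoint"]))
# ['gateway session']
print(allowed_sessions(["customEndpoint", "anthropic"]))
# ['gateway session', 'local Cowork session', 'direct Anthropic session']
```

Because the last two sessions share one provider value, the list allows or refuses them together.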

### Traffic that goes directly to Anthropic

When you use the `allowedProviders` key to allow only the gateway at `ANTHROPIC_BASE_URL`, some traffic can still go directly to Anthropic, for example:

* [Cloud sessions](/docs/en/llm-gateway-connect#slack-cloud-sessions-and-remote-control), if a developer has a claude.ai login
* [Voice dictation](/docs/en/voice-dictation) audio, if a developer has a claude.ai login and no [gateway credential](#subscriptions-and-gateways)
* Version checks and telemetry, unless you [turn off nonessential traffic](/docs/en/llm-gateway-connect#turn-off-traffic-outside-the-gateway-path)
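
The conditions in this list can be written as a small checklist for reviewing one machine's setup. The function and parameter names are hypothetical, and the sketch covers only these three examples, so an empty result doesn't prove that no traffic reaches Anthropic directly.

```python
def direct_traffic(
    claude_ai_login: bool,
    gateway_credential: bool,
    nonessential_traffic_off: bool,
) -> list[str]:
    """Hypothetical checklist of the listed traffic that can bypass the gateway."""
    traffic = []
    if claude_ai_login:
        traffic.append("cloud sessions")
    if claude_ai_login and not gateway_credential:
        traffic.append("voice dictation audio")
    if not nonessential_traffic_off:
        traffic.append("version checks and telemetry")
    return traffic


# A logged-in developer with a gateway credential and nonessential traffic turned off.
print(direct_traffic(True, True, True))  # ['cloud sessions']
```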

## Subscriptions and gateways

While a [gateway credential variable](/docs/en/llm-gateway-connect#set-the-credential-variable) or `apiKeyHelper` is active, requests carry that credential in place of a developer's claude.ai subscription login, and the subscription's usage limits don't apply to those requests. Claude Code keeps a saved claude.ai login on the machine but doesn't send it with them. That traffic is billed per token to whoever owns the credential the gateway forwards, such as your organization's Anthropic Console account, or your account on Amazon Bedrock, Google Cloud's Agent Platform, or Microsoft Foundry when the gateway routes there.

[`ANTHROPIC_BASE_URL`](/docs/en/llm-gateway-connect#set-the-base-url-and-credential) is the variable that points Claude Code at the gateway. Setting only that variable, without a gateway credential or [company sign-in](/docs/en/llm-gateway-rollout#set-up-sign-in-with-company-accounts), doesn't replace the subscription. Requests still route through the gateway, but a saved claude.ai login remains the active credential, so its usage limits and billing apply. Gateways that pass this traffic on to Anthropic must forward `Authorization` and the OAuth capability in `anthropic-beta`; see the [request headers reference](/docs/en/llm-gateway-protocol#request-headers).
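
The two cases can be summarized in a simplified model that assumes `ANTHROPIC_BASE_URL` is already set and leaves company sign-in out. `RequestAuth` and `resolve_auth` are hypothetical names, and this is not Claude Code's credential resolution code.

```python
from dataclasses import dataclass


@dataclass(frozen=True)
class RequestAuth:
    """Hypothetical summary of how a request sent to the gateway is authenticated."""

    credential: str
    subscription_limits_apply: bool


def resolve_auth(gateway_credential: bool, claude_ai_login: bool) -> RequestAuth:
    """Pick the active credential, assuming the base URL points at a gateway."""
    if gateway_credential:
        # A credential variable or apiKeyHelper wins; a saved login is not sent.
        return RequestAuth("gateway credential", subscription_limits_apply=False)
    if claude_ai_login:
        # Base URL only: the subscription login stays the active credential.
        return RequestAuth("claude.ai login", subscription_limits_apply=True)
    # Assumption: with neither, this model has no credential to send.
    return RequestAuth("none", subscription_limits_apply=False)


print(resolve_auth(gateway_credential=True, claude_ai_login=True).credential)   # gateway credential
print(resolve_auth(gateway_credential=False, claude_ai_login=True).credential)  # claude.ai login
```

The base URL decides where requests go, while the credential decides whose limits and billing apply.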

## Keep dynamic workflows off in gateway sessions

If you turn off [dynamic workflows](/docs/en/workflows) on the [Claude Code admin settings](https://claude.ai/admin-settings/claude-code) page, developers can still run them in sessions where `ANTHROPIC_BASE_URL` points at an LLM gateway. In those sessions, the `Organization policy` line in `/status` reads `not fetched with a custom ANTHROPIC_BASE_URL`. The variable can come from a developer's shell or a settings file, including a repository's `.claude/settings.json`.

To keep workflows off or block gateways, set one of these keys in a [managed settings file or MDM policy](/docs/en/managed-settings#delivery-mechanisms):

* **Keep workflows off**: set [`disableWorkflows`](/docs/en/settings-reference#disableworkflows) to `true`
* **Block gateways**: set [`allowedProviders`](/docs/en/settings-reference#allowedproviders) to `["anthropic"]`. Claude Code then refuses to start a session that uses an LLM gateway or a cloud provider such as Amazon Bedrock. This requires Claude Code v2.1.285 or later.

If you deliver managed settings from [more than one source](/docs/en/managed-settings#how-claude-code-combines-managed-sources), such as a file and [server-managed settings](/docs/en/server-managed-settings), set the same key in each source.
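
A minimal sketch of applying one policy to every source and confirming none was missed. The source labels, their existing contents, and both helper functions are hypothetical; only the two policy keys come from this page.

```python
KEEP_WORKFLOWS_OFF = {"disableWorkflows": True}
BLOCK_GATEWAYS = {"allowedProviders": ["anthropic"]}


def apply_to_all(sources: dict[str, dict], policy: dict) -> dict[str, dict]:
    """Return copies of each source with the policy keys set."""
    return {name: {**settings, **policy} for name, settings in sources.items()}


def missing_from(sources: dict[str, dict], policy: dict) -> list[str]:
    """List the sources where any policy key is absent or has a different value."""
    return [
        name
        for name, settings in sources.items()
        if any(settings.get(key) != value for key, value in policy.items())
    ]


# Hypothetical starting point: only the file carries the key.
sources = {"file": {"disableWorkflows": True}, "server-managed": {}}

print(missing_from(sources, KEEP_WORKFLOWS_OFF))  # ['server-managed']
updated = apply_to_all(sources, KEEP_WORKFLOWS_OFF)
print(missing_from(updated, KEEP_WORKFLOWS_OFF))  # []
```

Pass `BLOCK_GATEWAYS` instead to check or apply the second option.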

## Related pages

* [Gateway overview](/docs/en/gateways): how a gateway works and how to choose between Claude apps gateway and another product
* [Claude apps gateway](/docs/en/claude-apps-gateway): Anthropic's self-hosted gateway with SSO sign-in and OTLP telemetry
* [Connect Claude Code to an LLM gateway](/docs/en/llm-gateway-connect): set the base URL and credential on your own machine, with per-surface configuration and a troubleshooting table
* [Roll out an LLM gateway for your organization](/docs/en/llm-gateway-rollout): the admin checklist for deploying a gateway, issuing developer credentials, and distributing managed settings
* [Gateway compatibility guide](/docs/en/llm-gateway-protocol): what Claude Code sends to a gateway, for operators configuring one, covering endpoints, headers to forward, and feature pass-through