# Connect Claude Code to an LLM gateway
Source: https://code.claude.com/docs/en/llm-gateway-connect

Point Claude Code at your organization's LLM gateway. Check whether your admin already configured it, or set the base URL and credential yourself, then verify the connection and fix gateway errors.

An [LLM gateway](/docs/en/llm-gateway) is a proxy your organization runs between Claude Code and the model provider. While a [gateway credential](/docs/en/llm-gateway#subscriptions-and-gateways) from your organization is active, Claude Code uses it instead of your personal claude.ai login.

This page is for developers running Claude Code through a gateway their organization operates.

> [!NOTE]
>
> * To deploy a gateway for your organization, see [Roll out an LLM gateway](/docs/en/llm-gateway-rollout)
> * For what Claude Code sends to a gateway, see the [gateway compatibility guide](/docs/en/llm-gateway-protocol)

## Check for an existing configuration

Administrators can distribute the gateway address and credential through [managed settings](/docs/en/managed-settings), device management, or an [`apiKeyHelper`](#rotate-credentials-with-apikeyhelper), so Claude Code picks them up at startup.

To check whether your organization distributed them, follow these steps:

**1. Start Claude Code**

Run `claude`. If it opens on the **Sign in to your organization's gateway** screen, press Enter and sign in with your company account. If it opens to another login screen, ask your administrator how to sign in, or [configure Claude Code yourself](#configure-claude-code-yourself) below.

**2. Check the Status tab**

Once you're in a session, run `/status`, which opens on the **Status** tab, and check these lines:

* `Anthropic base URL`: this line only appears when a gateway address is set. If it isn't there, Claude Code isn't pointed at the gateway; [configure it yourself](#configure-claude-code-yourself) below.
* `Auth token` or `API key`: a line naming `ANTHROPIC_AUTH_TOKEN`, `ANTHROPIC_API_KEY`, or an `apiKeyHelper` confirms a gateway credential is active.
* `Unused API key`: the session isn't using the key in `ANTHROPIC_API_KEY`. If it's your gateway key, turn on the **Use custom API key** option in `/config`.
* `Login method`: if this line names a claude.ai account and no other line shows your gateway credential, [set the credential yourself](#set-the-credential-variable).
* `Gateway sign-in`: this line appears when your organization has you sign in with your company account. If it says `not signed in`, run `/login`.

**3. Send a test message**

Close the `/status` menu and send any prompt in Claude Code. A normal response from Claude, with no error, confirms the gateway connection works.

If the lines in the `/status` menu look right but the message to Claude fails, see the [troubleshooting table](#troubleshoot-gateway-errors).

## Configure Claude Code yourself

To configure Claude Code for the gateway yourself, get the following from your gateway team:

* The gateway's base URL
* A credential: a key or token string, or a command that fetches one
  * If your gateway team didn't say which kind of credential it is, the [credential variable section](#set-the-credential-variable) below covers what to try

The sections below cover the configuration in order:

* [Set the credential variable](#set-the-credential-variable) and [set the base URL](#set-the-base-url-and-credential): the two variables every gateway connection needs
* [Verify the connection](#verify-the-connection): confirm it works before persisting anything
* [Configure each surface](#configure-each-surface): apply your gateway credentials to surfaces other than the Claude Code CLI, such as VS Code
* [Additional configuration](#additional-configuration): variables some gateways need beyond the base URL and credential, such as a custom header, a credential helper, model discovery, a provider-format base URL, or turning off traffic outside the gateway path. Set these only if your administrator named them or your network restricts egress

### Set the credential variable

To authenticate Claude Code to the gateway, set your credential in an environment variable. Which variable depends on what your gateway team told you:

| Set the credential in | Use when |
| :- | :- |
| `ANTHROPIC_AUTH_TOKEN` | Your gateway team said "bearer token" or "Authorization header" |
| `ANTHROPIC_API_KEY` | Your gateway team said "API key" or "x-api-key" |
| [`apiKeyHelper`](#rotate-credentials-with-apikeyhelper) | The credential rotates or comes from a vault |

If you weren't told which kind, use `ANTHROPIC_AUTH_TOKEN`; the [verification request](#verify-the-connection) below shows how to tell if you need to switch.

### Set the base URL and credential

Set the gateway's base URL and the credential variable you picked above as environment variables. The examples use `ANTHROPIC_AUTH_TOKEN`; swap it for `ANTHROPIC_API_KEY` if that's [the variable you picked](#set-the-credential-variable). You can set them [in your shell](#set-as-shell-environment-variables), which lasts for one terminal session, or [in a Claude Code settings file](#set-in-a-settings-file), which persists across sessions.

For your first connection, start with shell exports and run the [verification request](#verify-the-connection) before moving the values to a settings file.

#### Set as shell environment variables

Replace the values with the ones your gateway team gave you:

> [tab] Bash or Zsh
>
> ```bash theme={null}
> export ANTHROPIC_BASE_URL=https://llm-gateway.example.com
> export ANTHROPIC_AUTH_TOKEN=sk-gateway-key
> ```

> [tab] PowerShell
>
> ```powershell theme={null}
> $env:ANTHROPIC_BASE_URL = "https://llm-gateway.example.com"
> $env:ANTHROPIC_AUTH_TOKEN = "sk-gateway-key"
> ```

Shell exports apply only to that terminal session and programs started from it. An editor launched from the dock or Start menu won't see them. To make the values persist across new terminals, add the same lines to your shell profile, such as `~/.zshrc`, `~/.bashrc`, or your PowerShell `$PROFILE`.
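
If you script this step, avoid adding the same line every time the script runs. This minimal sketch appends an export only when the profile doesn't already contain it. The `persist_export` function is a hypothetical helper, not part of Claude Code, and it assumes the value contains no single quote.

```bash theme={null}
# persist_export is a hypothetical helper, not part of Claude Code.
# Usage: persist_export PROFILE NAME VALUE
persist_export() {
  local profile="$1" name="$2" value="$3"
  # Assumption: the value contains no single quote.
  local line="export $name='$value'"

  touch "$profile"
  # Skip the write if this exact line is already in the profile.
  if grep -qxF -- "$line" "$profile"; then
    return 0
  fi
  # Add a newline first if the file doesn't end with one.
  if [ -n "$(tail -c 1 "$profile")" ]; then
    echo >> "$profile"
  fi
  printf '%s\n' "$line" >> "$profile"
}
```

For example, `persist_export ~/.zshrc ANTHROPIC_BASE_URL https://llm-gateway.example.com` adds the base URL once. A credential saved this way is stored in plain text in the profile.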

If you export the gateway only in your shell, it doesn't reliably reach background agents hosted by the [supervisor](/docs/en/agent-view#how-background-sessions-are-hosted); see [how each background session sources its gateway](/docs/en/agent-view#llm-gateway). Use a settings file for any gateway that background agents must always route through.

#### Set in a settings file

To keep the configuration across sessions and apply it to [background agents](/docs/en/agent-view#how-background-sessions-are-hosted), set the variables in the `env` block of a [settings file](/docs/en/settings). Settings files have different scopes:

* `~/.claude/settings.json` applies to all your projects. On Windows the path is `%USERPROFILE%\.claude\settings.json`
* `.claude/settings.local.json` applies to one project. Claude Code adds it to your global gitignore when it saves a setting there. If you create the file by hand or have Claude write it, add it to your gitignore first so you don't accidentally commit your credential

> [!WARNING]
>
> Don't put the credential in a project's `.claude/settings.json`. That file is committed and shared with everyone who clones the repository.

The `env` block looks the same in either file:

```json theme={null}
{
  "env": {
    "ANTHROPIC_BASE_URL": "https://llm-gateway.example.com",
    "ANTHROPIC_AUTH_TOKEN": "sk-gateway-key"
  }
}
```

When both a shell export and a settings-file `env` block set the same variable, the settings-file value applies. Run `/status` to see which base URL and credential source Claude Code is using.
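
When you create `.claude/settings.local.json` by hand, the order matters: ignore the file first, then write the credential. The sketch below follows that order. `init_local_settings` is a hypothetical helper; it assumes you want the entry in the project's `.gitignore` and that the values contain no quotes or backslashes that would need JSON escaping.

```bash theme={null}
# init_local_settings is a hypothetical helper, not part of Claude Code.
# Usage: init_local_settings PROJECT_DIR BASE_URL TOKEN
init_local_settings() {
  local project="$1" base_url="$2" token="$3"
  local entry=".claude/settings.local.json"

  # Don't overwrite settings that already exist.
  if [ -e "$project/$entry" ]; then
    echo "$entry already exists; edit it instead" >&2
    return 1
  fi

  # Ignore the file before the credential is written to disk.
  touch "$project/.gitignore"
  grep -qxF -- "$entry" "$project/.gitignore" ||
    printf '\n%s\n' "$entry" >> "$project/.gitignore"

  # Assumption: neither value needs JSON escaping.
  mkdir -p "$project/.claude"
  cat > "$project/$entry" <<EOF
{
  "env": {
    "ANTHROPIC_BASE_URL": "$base_url",
    "ANTHROPIC_AUTH_TOKEN": "$token"
  }
}
EOF
  # Make the file readable and writable only by you.
  chmod 600 "$project/$entry"
}
```

From the project root, run `init_local_settings . https://llm-gateway.example.com sk-gateway-key` with your own values.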

### Verify the connection

With the variables exported in your shell, send a one-token request directly to the gateway. This tests the URL and credential before you open Claude Code, so a failure points at the gateway, the network path, or the values you were given rather than at your Claude Code configuration. The commands below read the shell variables, so they need the [shell exports](#set-as-shell-environment-variables) even if you also put the values in a settings file.

> [tab] Bash or Zsh
>
> ```bash theme={null}
> curl -sS -w '\n%{http_code}\n' -X POST "$ANTHROPIC_BASE_URL/v1/messages" \
>   -H "Authorization: Bearer $ANTHROPIC_AUTH_TOKEN" \
>   -H "anthropic-version: 2023-06-01" \
>   -H "content-type: application/json" \
>   -d '{"model": "claude-sonnet-4-6", "max_tokens": 1, "messages": [{"role": "user", "content": "."}]}'
> ```

> [tab] PowerShell
>
> ```powershell theme={null}
> Invoke-RestMethod -Method Post -Uri "$env:ANTHROPIC_BASE_URL/v1/messages" `
>   -Headers @{ "Authorization" = "Bearer $env:ANTHROPIC_AUTH_TOKEN"; "anthropic-version" = "2023-06-01" } `
>   -ContentType "application/json" `
>   -Body '{"model": "claude-sonnet-4-6", "max_tokens": 1, "messages": [{"role": "user", "content": "."}]}'
> ```

If your gateway expects keys in the `x-api-key` header, replace the `Authorization` header with `x-api-key: $ANTHROPIC_API_KEY` in the Bash command, or the `"Authorization"` hashtable entry with `"x-api-key" = "$env:ANTHROPIC_API_KEY"` in the PowerShell command.
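
If you don't know which header the gateway reads, it can help to wrap the request so you can try both. This sketch sends the same curl request with either header. The `probe_gateway` name and its `bearer` and `api-key` arguments are hypothetical.

```bash theme={null}
# probe_gateway is a hypothetical helper, not part of Claude Code.
# Usage: probe_gateway bearer|api-key
probe_gateway() {
  local auth_header
  # Pick the header and the variable that supplies its value.
  case "$1" in
    bearer)  auth_header="Authorization: Bearer $ANTHROPIC_AUTH_TOKEN" ;;
    api-key) auth_header="x-api-key: $ANTHROPIC_API_KEY" ;;
    *) echo "usage: probe_gateway bearer|api-key" >&2; return 2 ;;
  esac

  # Print the response body, then the HTTP status code on its own line.
  curl -sS -w '\n%{http_code}\n' -X POST "$ANTHROPIC_BASE_URL/v1/messages" \
    -H "$auth_header" \
    -H "anthropic-version: 2023-06-01" \
    -H "content-type: application/json" \
    -d '{"model": "claude-sonnet-4-6", "max_tokens": 1, "messages": [{"role": "user", "content": "."}]}'
}
```

Run `probe_gateway bearer` with `ANTHROPIC_AUTH_TOKEN` exported, or `probe_gateway api-key` with `ANTHROPIC_API_KEY` exported.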

The response tells you whether the URL and credential work:

* **A response with a `content` field**: the gateway is reachable and the credential works
* **An error naming an unknown model**: the URL and credential work, since the gateway authenticated the request before rejecting the model name
* **`401`**: the credential was rejected. If you guessed the variable, export the credential in the other one and rerun the request with the matching header
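
These three outcomes can be sketched as a filter for the curl command's output, which ends with the HTTP status code on its own line. `classify_probe` is a hypothetical helper. Gateways word their errors differently, so treating any other 4xx body that mentions "model" as an unknown-model error is an assumption; read the body yourself when in doubt.

```bash theme={null}
# classify_probe is a hypothetical helper, not part of Claude Code.
# It reads the curl output on stdin: the body, then the status code on the last line.
classify_probe() {
  local output code body
  output="$(cat)"
  code="$(printf '%s\n' "$output" | tail -n 1)"
  body="$(printf '%s\n' "$output" | sed '$d')"

  case "$code" in
    401) echo "credential rejected" ;;
    2??)
      if printf '%s' "$body" | grep -q '"content"'; then
        echo "ok"
      else
        echo "unclear: HTTP $code without a content field"
      fi ;;
    4??)
      # Assumption: an unknown-model error mentions the word "model".
      if printf '%s' "$body" | grep -qi 'model'; then
        echo "probably authenticated: check the model name"
      else
        echo "unclear: HTTP $code"
      fi ;;
    *) echo "unclear: HTTP $code" ;;
  esac
}
```

To use it, append `| classify_probe` to the curl command.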

#### Confirm in Claude Code

Start `claude` from the same shell so it inherits the exports, send a message, and run `/status`.

On the **Status** tab, the `Anthropic base URL` line should show your gateway address, which confirms that requests route there. If the line is missing, the variable didn't reach the session. An `Auth token` or `API key` line naming the variable you set confirms that Claude Code is using the gateway credential rather than a saved claude.ai login.

If the message fails, or `/status` doesn't show the gateway URL, see the [troubleshooting table](#troubleshoot-gateway-errors) below.

### How the credential variable maps to a header

Claude Code picks the HTTP header for your gateway credential by where you set the credential:

| Credential source | Header |
| :- | :- |
| `ANTHROPIC_AUTH_TOKEN` | `Authorization: Bearer` |
| `ANTHROPIC_API_KEY` | `x-api-key` |
| `apiKeyHelper` | Both headers |

A credential in the wrong variable reaches the gateway in a header it doesn't read, and the request fails with `401`.

### Conflicts with an existing login

If you're also signed in to claude.ai, set the gateway variables for the CLI or the [VS Code extension](#vs-code-extension). What you do next depends on which credential variable you set:

* **`ANTHROPIC_API_KEY`**: before you send a message, [set it and the base URL in your shell](#set-as-shell-environment-variables), [run `claude`](/docs/en/setup), and approve the key [when asked](#troubleshoot-gateway-errors). Until then, interactive sessions and the extension use your login.
* **`ANTHROPIC_AUTH_TOKEN`**: no further step is needed. The token replaces your login right away.

Run `/status` to confirm which credential source is active. If startup shows an auth-conflict warning naming two sources, follow the step that it lists for the credential you want to use. To clear the saved login, run `/logout`. That also clears an API key's approval, so approve the key again afterward.
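
To find where competing credentials come from, you can list the credential names set in your shell and in your settings files without printing their values. `list_credential_sources` is a hypothetical helper that does a plain text search. It checks only the files you pass and doesn't see a saved claude.ai login, so `/status` remains the authoritative view.

```bash theme={null}
# list_credential_sources is a hypothetical helper, not part of Claude Code.
# Usage: list_credential_sources [SETTINGS_FILE...]
list_credential_sources() {
  local name file
  # Exported variables in the current shell.
  for name in ANTHROPIC_AUTH_TOKEN ANTHROPIC_API_KEY; do
    if [ -n "$(printenv "$name")" ]; then
      echo "shell: $name"
    fi
  done
  # Quoted key names in each settings file; values are never printed.
  for file in "$@"; do
    [ -f "$file" ] || continue
    grep -oE '"(ANTHROPIC_AUTH_TOKEN|ANTHROPIC_API_KEY|apiKeyHelper)"' "$file" |
      tr -d '"' |
      while read -r name; do echo "$file: $name"; done
  done
}
```

For example, run `list_credential_sources ~/.claude/settings.json .claude/settings.local.json` from the project root.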

## Configure each surface

The CLI reads the variables you set [in your shell](#set-as-shell-environment-variables) or [in a settings file](#set-in-a-settings-file). The sections below cover the other surfaces: the VS Code extension, the desktop app, GitHub Actions, the Agent SDK, and cloud surfaces such as Claude Tag and the web.

### VS Code extension

To set the gateway variables for the [VS Code extension](/docs/en/vs-code), run the **Preferences: Open User Settings (JSON)** command and add them to the `claudeCode.environmentVariables` setting:

```json theme={null}
{
  "claudeCode.environmentVariables": [
    { "name": "ANTHROPIC_BASE_URL", "value": "https://llm-gateway.example.com" },
    { "name": "ANTHROPIC_AUTH_TOKEN", "value": "sk-gateway-key" }
  ]
}
```

To apply the saved setting, run the **Developer: Reload Window** command from the Command Palette.

### Desktop app

The Claude desktop app reads gateway routing from its [third-party inference configuration](https://claude.com/docs/third-party/claude-desktop/gateway).

To use your gateway in the app when your organization hasn't [deployed that configuration](/docs/en/llm-gateway-rollout#distribute-through-managed-settings), enter it yourself:

1. To add the **Developer** menu, select **Help > Troubleshooting > Enable Developer Mode**. The app restarts.
2. Select **Developer > Configure Third-Party Inference**.
3. Enter your gateway base URL. For the credential and the remaining fields, see the [desktop gateway docs](https://claude.com/docs/third-party/claude-desktop/gateway).

If the desktop app shows `Gateway was unreachable`, the app couldn't reach the configured base URL at startup; check the URL and network path with the [curl test above](#verify-the-connection).
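
curl's exit code can narrow down which part of the network path failed. This sketch needs no credential, because it only checks whether anything answers at the base URL. `diagnose_reachability` is a hypothetical helper, the 15-second limit is an arbitrary choice, and it assumes your terminal uses the same network and proxy settings as the app.

```bash theme={null}
# diagnose_reachability is a hypothetical helper, not part of Claude Code.
# Usage: diagnose_reachability BASE_URL
diagnose_reachability() {
  local rc=0
  # Discard the body; without --fail, any HTTP status exits 0.
  curl -s -o /dev/null --max-time 15 "$1" || rc=$?
  case "$rc" in
    0)     echo "reachable: the server sent an HTTP response" ;;
    6)     echo "DNS: the hostname did not resolve" ;;
    7)     echo "connection failed: check the address, VPN, or firewall" ;;
    28)    echo "timed out" ;;
    35|60) echo "TLS: handshake or certificate verification failed" ;;
    *)     echo "curl exited with code $rc" ;;
  esac
}
```

For example, run `diagnose_reachability https://llm-gateway.example.com` with your own base URL.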

With the gateway configuration active, the environment selector doesn't offer Anthropic-hosted cloud environments, and [Remote Control](/docs/en/remote-control) is unavailable.

#### SSH sessions from the desktop app

With a gateway configuration, SSH sessions require Claude Desktop v1.40609.0 or later. Before you connect, check the allowlist and the gateway's address:

* **Allowed hosts**: SSH sessions are off by default. To turn them on, you or your administrator lists the allowed hosts in the [`sshHostAllowlist`](https://claude.com/docs/third-party/claude-desktop/configuration#sshhostallowlist) key of the third-party inference configuration
* **Gateway address**: the remote machine connects to the gateway itself, so a gateway at `localhost` on your computer doesn't work for SSH sessions

See [SSH remote sessions in Claude Desktop on 3P](https://claude.com/docs/third-party/claude-desktop/ssh-remote-sessions). You can also run the CLI on the remote host with [`ANTHROPIC_BASE_URL` and the gateway credential](#set-the-base-url-and-credential) set there.
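
Because the remote machine makes the gateway connection, test from that machine rather than from your own. This sketch rejects loopback addresses and then runs curl over SSH. Both function names are hypothetical, and it assumes the remote host has curl and a POSIX shell and that the URL contains no single quote.

```bash theme={null}
# Hypothetical helpers, not part of Claude Code or Claude Desktop.

# Succeeds when the URL's host is localhost, 127.x.x.x, or [::1].
is_loopback_url() {
  local host="${1#*://}"
  host="${host%%/*}"   # drop the path
  host="${host##*@}"   # drop any user info
  case "$host" in
    localhost|localhost:*|127.[0-9]*|\[::1\]|\[::1\]:*) return 0 ;;
    *) return 1 ;;
  esac
}

# Usage: check_gateway_from_remote SSH_HOST BASE_URL
check_gateway_from_remote() {
  if is_loopback_url "$2"; then
    echo "a loopback address points at the remote host itself, not your computer" >&2
    return 1
  fi
  # Print the HTTP status the remote host receives; 000 means no HTTP response.
  # Assumption: the URL contains no single quote.
  ssh "$1" "curl -s -o /dev/null -w '%{http_code}\n' --max-time 15 '$2'"
}
```

Any status other than `000` suggests the remote host can reach the gateway; it doesn't test the credential.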

### GitHub Actions

[Claude Code GitHub Actions](/docs/en/github-actions) reads `ANTHROPIC_BASE_URL`, `ANTHROPIC_API_KEY`, and `ANTHROPIC_CUSTOM_HEADERS` from environment variables. To route the action through your gateway, set the base URL and credential in an `env` block on the action's step.

Remove the `anthropic_api_key` input from the action's step, because the input overrides the `ANTHROPIC_API_KEY` variable. If that leaves the step with no inputs, remove its `with` key too.

For an `x-api-key` gateway, set the base URL and the gateway key:

```yaml theme={null}
steps:
  - uses: anthropics/claude-code-action@v1
    env:
      ANTHROPIC_BASE_URL: https://llm-gateway.example.com
      ANTHROPIC_API_KEY: ${{ secrets.GATEWAY_API_KEY }}
```

For a bearer-token gateway, set both the `ANTHROPIC_API_KEY` and `ANTHROPIC_AUTH_TOKEN` variables to the gateway key:

```yaml theme={null}
steps:
  - uses: anthropics/claude-code-action@v1
    env:
      ANTHROPIC_BASE_URL: https://llm-gateway.example.com
      ANTHROPIC_API_KEY: ${{ secrets.GATEWAY_API_KEY }}
      ANTHROPIC_AUTH_TOKEN: ${{ secrets.GATEWAY_API_KEY }}
```

With a bearer-token gateway, Claude Code sends the `ANTHROPIC_AUTH_TOKEN` value in the `Authorization` header. Keep the `ANTHROPIC_API_KEY` variable to pass the credential check that the action runs before it starts Claude Code.

For the action's other authentication options, including `CLAUDE_CODE_OAUTH_TOKEN` and workload identity federation, see [Claude Code GitHub Actions](/docs/en/github-actions) and the action's [README](https://github.com/anthropics/claude-code-action#readme).

### Agent SDK

The [Agent SDK](/docs/en/agent-sdk/overview) has no gateway-specific options; it passes environment variables to the Claude Code process it spawns. Each SDK accepts an `env` option that sets the spawned process's environment, and the TypeScript and Python SDKs treat it differently:

* TypeScript: the spawned process inherits the parent environment by default, but setting `options.env` replaces the environment entirely. Spread `process.env` into it to keep your gateway variables.
* Python: `ClaudeAgentOptions(env=...)` merges on top of the inherited environment, so gateway variables set in the parent process carry through without spreading.

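```ts TypeScript theme={null}
import { query } from "@anthropic-ai/claude-agent-sdk"

const result = query({
  prompt: "...",
  options: {
    env: {
      // options.env replaces the environment, so copy the parent's first
      ...process.env,
      ANTHROPIC_BASE_URL: "https://llm-gateway.example.com",
      ANTHROPIC_AUTH_TOKEN: process.env.GATEWAY_KEY,
    },
  },
})

// query() returns an async iterable of messages
for await (const message of result) {
  console.log(message)
}
```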

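```python Python theme={null}
import os

from claude_agent_sdk import ClaudeAgentOptions

# env merges on top of the inherited environment, so no copy is needed
options = ClaudeAgentOptions(
    env={
        "ANTHROPIC_BASE_URL": "https://llm-gateway.example.com",
        "ANTHROPIC_AUTH_TOKEN": os.environ["GATEWAY_KEY"],
    }
)
```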

### Cloud sessions, Claude Tag, and Remote Control

[Cloud sessions](/docs/en/claude-code-on-the-web) and [Claude Tag](https://claude.com/docs/claude-tag/overview) aren't part of a gateway deployment. To turn cloud sessions off, see [Admin console controls](/docs/en/desktop#admin-console-controls).

[Remote Control](/docs/en/remote-control) and [voice dictation](/docs/en/voice-dictation) both rely on a claude.ai identity: Remote Control to pair a live session with your account, and voice dictation to reach the claude.ai transcription endpoint. They are unavailable while `ANTHROPIC_API_KEY`, `ANTHROPIC_AUTH_TOKEN`, or an `apiKeyHelper` is active. Remote Control is also disabled while `ANTHROPIC_BASE_URL` points at a non-Anthropic host, so signing in with claude.ai isn't enough on its own.

To restore either feature, log in with claude.ai and unset the gateway variables that feature checks:

* Voice dictation: unset the gateway credential
* Remote Control: unset the gateway credential and `ANTHROPIC_BASE_URL`

The Remote Control section of `claude doctor` names what is currently blocking Remote Control.

Both features stay unavailable with [company sign-in](/docs/en/llm-gateway-rollout#set-up-sign-in-with-company-accounts).
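
If your gateway values come only from shell exports, you can clear them for a single command and leave the rest of the terminal session unchanged. `without_gateway` is a hypothetical wrapper around `env -u`. It doesn't affect values in a settings-file `env` block or an `apiKeyHelper`, which you'd remove from the settings file instead.

```bash theme={null}
# without_gateway is a hypothetical helper, not part of Claude Code.
# It runs a command with the gateway variables removed from that command's environment only.
without_gateway() {
  env -u ANTHROPIC_API_KEY -u ANTHROPIC_AUTH_TOKEN -u ANTHROPIC_BASE_URL "$@"
}
```

For example, `without_gateway claude` starts a session that doesn't inherit the exported gateway URL or credential.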

## Additional configuration

These settings cover cases beyond the base URL and credential. Set them only if your administrator's instructions, your network's egress rules, or the [troubleshooting table](#troubleshoot-gateway-errors) call for one.

### Send additional headers

Some gateways route or tag requests using a custom header in addition to the credential, for example a tenant identifier or a routing key. To send one, set [`ANTHROPIC_CUSTOM_HEADERS`](/docs/en/env-vars) with one `Name: Value` pair per line. The example below adds a routing header named `X-Org-Route`:

> [tab] Bash or Zsh
>
> ```bash theme={null}
> export ANTHROPIC_CUSTOM_HEADERS="X-Org-Route: prod"
> ```

> [tab] PowerShell
>
> ```powershell theme={null}
> $env:ANTHROPIC_CUSTOM_HEADERS = "X-Org-Route: prod"
> ```
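
To send more than one header from the shell, the value needs a real newline between pairs. In Bash and Zsh, a `\n` typed inside double quotes stays a literal backslash and `n`, so one option is to build the value with `printf`. The header names here are placeholders for the ones your gateway team gives you.

```bash theme={null}
# printf turns \n into a real newline; the header names are placeholders.
export ANTHROPIC_CUSTOM_HEADERS="$(printf 'X-Org-Route: prod\nX-Tenant: example')"

# Show the value to confirm there is one Name: Value pair per line.
printf '%s\n' "$ANTHROPIC_CUSTOM_HEADERS"
```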

You can also set `ANTHROPIC_CUSTOM_HEADERS` in the `env` block of a settings file. Use `\n` between pairs there, since JSON strings can't span multiple lines:

```json theme={null}
{
  "env": {
    "ANTHROPIC_CUSTOM_HEADERS": "X-Org-Route: prod\nX-Tenant: example"
  }
}
```

Routing and tenant header names like these count as [headers that need approval](/docs/en/server-managed-settings#environment-variables-and-the-approval-dialog). When the headers come from a project settings file, Claude Code applies them under the [rules for when it applies `env` values](/docs/en/settings-reference#when-claude-code-applies-env-values).

To send a short-lived token in an extra header, set the [`customHeadersHelper`](/docs/en/settings-reference#customheadershelper) settings key to a command that prints the header as JSON. For a credential in `Authorization` or `x-api-key`, use the [`apiKeyHelper`](#rotate-credentials-with-apikeyhelper) key.
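
A header helper might look like the sketch below. The `X-Route-Token` header, the vault path and field, and the function name are hypothetical. The output is a JSON object that maps the header name to its value.

```bash theme={null}
# print_route_header, the vault path, and X-Route-Token are hypothetical.
print_route_header() {
  local token
  # Fail without printing anything if the token can't be fetched.
  token="$(vault kv get -field=token secret/llm-gateway/route-token)" || return 1
  # Prints {"Name": "value"}. Assumption: the token needs no JSON escaping.
  printf '{"X-Route-Token": "%s"}\n' "$token"
}
```

Save the function in an executable script that ends with a call to `print_route_header`, and point `customHeadersHelper` at that script.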

### Add gateway models to the model picker

To select your gateway's models from the `/model` picker, set `CLAUDE_CODE_ENABLE_GATEWAY_MODEL_DISCOVERY=1` in your shell.

To save the variable instead, add it to the `env` block of `~/.claude/settings.json`:

```json theme={null}
{
  "env": {
    "CLAUDE_CODE_ENABLE_GATEWAY_MODEL_DISCOVERY": "1"
  }
}
```

Claude Code then queries the gateway for its model list at startup. It adds the IDs that contain `claude` or `anthropic` to the picker, unless a [`modelPicker` lineup](/docs/en/settings-reference#modelpicker) replaces the built-in options. For other names, see [Add a custom model option](/docs/en/model-config#add-a-custom-model-option).
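
To estimate which of your gateway's IDs would pass that filter, you can approximate it with a substring match. `preview_picker_models` is a hypothetical helper that matches case-insensitively, as the filter does, and every ID except `claude-sonnet-4-6` is made up for the example.

```bash theme={null}
# preview_picker_models is a hypothetical approximation of the discovery filter.
# It reads model IDs on stdin, one per line. Matching ignores case.
preview_picker_models() {
  grep -iE 'claude|anthropic'
}

# team-default and anthropic.example-model are made-up IDs; team-default is filtered out.
printf '%s\n' claude-sonnet-4-6 team-default anthropic.example-model | preview_picker_models
```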

To confirm discovery ran, start `claude --debug` and look for the `[gatewayDiscovery]` lines in the debug log at `~/.claude/debug/<session-id>.txt`. The first time discovery succeeds, Claude Code logs how many models it cached, and it logs again only when the gateway's list changes. A `404`, timeout, or redirect appears there too. For when discovery runs, what it filters, and the response format gateways serve, see the [model discovery reference](/docs/en/llm-gateway-protocol#model-discovery).
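
Because the success line appears only on the first discovery and when the list changes, the newest log may not contain it. This sketch searches the whole debug directory instead. `show_discovery_log` is a hypothetical helper that assumes the default log location.

```bash theme={null}
# show_discovery_log is a hypothetical helper, not part of Claude Code.
# Usage: show_discovery_log [DEBUG_DIR]
show_discovery_log() {
  local dir="${1:-$HOME/.claude/debug}"
  # -F matches the brackets literally; -H prefixes each line with its log file.
  grep -rHF -- '[gatewayDiscovery]' "$dir"
}
```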

### Rotate credentials with apiKeyHelper

An `apiKeyHelper` is a command Claude Code runs to fetch your gateway credential, instead of reading it from a static environment variable.

Use a helper when the credential expires on a schedule, comes from a vault or SSO command, or your administrator told you to configure one. If your credential is a fixed string you set once, the [credential variable](#set-the-credential-variable) is all you need and you can skip this section.

The helper is any shell command that prints the current credential to stdout. Claude Code runs it through your system shell, so on Windows it can be an executable or a PowerShell invocation. Make the command print nothing but the credential. On Claude Code v2.1.227 or later, a banner or a log line printed alongside the key makes the [helper fail](/docs/en/errors#your-apikeyhelper-script-is-failing). Write the script, make it executable, and reference it from `apiKeyHelper` in your [settings file](/docs/en/settings):

> [tab] Bash or Zsh
>
> For example, a script that reads from a vault:
>
> ```bash theme={null}
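> #!/bin/bash
> # Save as ~/bin/get-gateway-key.sh and make it executable with chmod +x
> # Prints only the api_key field of the secret to stdout
> vault kv get -field=api_key secret/llm-gateway/claude-code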
> ```
>
> Reference its path in `~/.claude/settings.json`:
>
> ```json theme={null}
> {
>   "apiKeyHelper": "~/bin/get-gateway-key.sh"
> }
> ```

> [tab] PowerShell
>
> For example, a script that reads from a vault:
>
> ```powershell theme={null}
> # Save as C:\scripts\get-gateway-key.ps1; prints only the api_key field
> vault kv get -field=api_key secret/llm-gateway/claude-code
> ```
>
> Reference the PowerShell invocation in `%USERPROFILE%\.claude\settings.json`, escaping the backslashes in the JSON string:
>
> ```json theme={null}
> {
>   "apiKeyHelper": "powershell -NoProfile -File C:\\scripts\\get-gateway-key.ps1"
> }
> ```
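
Before you rely on a helper, check that it exits cleanly and prints only one line to stdout. `check_helper` is a hypothetical function that runs the command through `sh` and reports the result without showing the credential. It assumes the credential is a single line, and it approximates Claude Code's own validation rather than reproducing it.

```bash theme={null}
# check_helper is a hypothetical helper, not part of Claude Code.
# Usage: check_helper 'HELPER COMMAND'
check_helper() {
  local output
  # Capture stdout only; stderr still reaches the terminal.
  if ! output="$(sh -c "$1")"; then
    echo "helper exited with an error"
    return 1
  fi
  if [ -z "$output" ]; then
    echo "helper printed nothing"
    return 1
  fi
  # Assumption: a valid credential is exactly one line.
  if [ "$(printf '%s\n' "$output" | grep -c '')" -ne 1 ]; then
    echo "helper printed extra lines, such as a banner or log output"
    return 1
  fi
  echo "helper printed one line of ${#output} characters"
}
```

For example, run `check_helper '~/bin/get-gateway-key.sh'` with the same command you put in `apiKeyHelper`.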

Claude Code caches the helper's output for five minutes by default and re-runs the helper after the cache lifetime elapses. To change the lifetime, set `CLAUDE_CODE_API_KEY_HELPER_TTL_MS` in milliseconds, for example `CLAUDE_CODE_API_KEY_HELPER_TTL_MS=900000` for 15 minutes.

See [`apiKeyHelper`](/docs/en/settings-reference#apikeyhelper) for the other cases in which Claude Code re-runs the helper.
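
One way to choose the cache lifetime is to keep it shorter than the credential's own lifetime, so a cached value is refreshed before it expires. The 60-minute lifetime and 10-minute margin below are made-up values, and the sketch assumes the helper returns a newly issued credential each time it runs.

```bash theme={null}
# Hypothetical values: replace them with your credential's real lifetime and a margin you choose.
token_lifetime_min=60
margin_min=10

# Convert minutes to milliseconds: (60 - 10) * 60 * 1000
export CLAUDE_CODE_API_KEY_HELPER_TTL_MS=$(( (token_lifetime_min - margin_min) * 60 * 1000 ))
echo "$CLAUDE_CODE_API_KEY_HELPER_TTL_MS"   # prints 3000000
```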

The helper's value is sent in both the `Authorization` and `x-api-key` headers, so it works whichever header your gateway reads.

### Turn off traffic outside the gateway path

The gateway carries model requests, but Claude Code also sends nonessential background traffic outside the gateway path, to Anthropic and to third-party services such as GitHub: version checks, telemetry, release notes, and similar requests. On a network that only allows egress to the gateway, these requests fail and can appear as blocked connections in your egress monitoring.

To turn that traffic off, set `CLAUDE_CODE_DISABLE_NONESSENTIAL_TRAFFIC=1` alongside the gateway variables, in the same shell exports or settings-file `env` block:

> [tab] Bash or Zsh
>
> ```bash theme={null}
> export CLAUDE_CODE_DISABLE_NONESSENTIAL_TRAFFIC=1
> ```

> [tab] PowerShell
>
> ```powershell theme={null}
> $env:CLAUDE_CODE_DISABLE_NONESSENTIAL_TRAFFIC = "1"
> ```

Setting the variable also has these effects:

* It disables auto-updates, so plan for another update path, such as your package manager or managed distribution.
* It suppresses the [fast mode](/docs/en/fast-mode) availability check. On the Anthropic API, if `/fast` then reports that fast mode is unavailable, see [use fast mode behind proxies and LLM gateways](/docs/en/fast-mode#use-fast-mode-behind-proxies-and-llm-gateways) to restore fast mode.

The variable leaves these requests on, and each has its own control:

* The WebFetch tool's [domain safety check](/docs/en/data-usage#webfetch-domain-safety-check) still calls `api.anthropic.com`. If your network blocks that host, turn the check off with `skipWebFetchPreflight: true` in [settings](/docs/en/settings).
* Claude Code still adds the official plugin marketplace the first time you start an interactive terminal session. To stop that, see [Plugin marketplace requests](/docs/en/claude-apps-gateway-deploy#plugin-marketplace-requests).

For each telemetry stream and the variable that controls it, see [telemetry services](/docs/en/data-usage#telemetry-services).
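
On a network that allows egress only to the gateway, you may want both the variable and the WebFetch setting in one settings file. This sketch merges them into an existing file and keeps its other keys. `restrict_egress_settings` is a hypothetical helper, and it assumes `jq` is installed and the file is valid JSON.

```bash theme={null}
# restrict_egress_settings is a hypothetical helper; it assumes jq is installed.
# Usage: restrict_egress_settings SETTINGS_FILE
restrict_egress_settings() {
  local file="$1" tmp
  mkdir -p "$(dirname "$file")"
  # Start from an empty object if the file is missing or empty.
  [ -s "$file" ] || echo '{}' > "$file"
  tmp="$(mktemp)" || return 1
  # Write to a temporary file so a jq error leaves the original untouched.
  jq '.env.CLAUDE_CODE_DISABLE_NONESSENTIAL_TRAFFIC = "1"
      | .skipWebFetchPreflight = true' "$file" > "$tmp" && mv "$tmp" "$file"
}
```

For example, `restrict_egress_settings ~/.claude/settings.json` applies both settings to all your projects.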

### Route to a cloud provider through a gateway

To route to a cloud provider through a gateway, set a provider-specific base URL variable in place of `ANTHROPIC_BASE_URL`.

Use one only if your gateway team specifically named Amazon Bedrock, Google Cloud's Agent Platform, Microsoft Foundry, or the Claude Platform on AWS. If the [verification request](#verify-the-connection) above returned JSON, you can skip this section.

Set the block for the provider your gateway team named. The skip-auth variables in the Amazon Bedrock, Google Cloud's Agent Platform, and Claude Platform on AWS blocks tell Claude Code not to sign requests with the cloud provider's credentials, since the gateway holds those. If the gateway also needs its own token, where you put it depends on the provider:

* **Amazon Bedrock, Google Cloud's Agent Platform, or Claude Platform on AWS**: add `ANTHROPIC_AUTH_TOKEN` after the block. Claude Code sends it to the gateway as an `Authorization: Bearer` header. For a credential in a different scheme or header, use [`ANTHROPIC_CUSTOM_HEADERS`](#send-additional-headers) instead. Keep the skip-auth variable set either way, since without it Claude Code removes any `Authorization` header that `ANTHROPIC_AUTH_TOKEN`, an [`apiKeyHelper`](#rotate-credentials-with-apikeyhelper), or `ANTHROPIC_CUSTOM_HEADERS` would add.
* **Microsoft Foundry**: use `ANTHROPIC_FOUNDRY_API_KEY` as [its block](#microsoft-foundry) shows.

#### Amazon Bedrock

Leave `AWS_BEARER_TOKEN_BEDROCK` unset when the gateway issues its own credential. If you set it, Claude Code sends that [Amazon Bedrock API key](/docs/en/amazon-bedrock#2-configure-aws-credentials) as the `Authorization` header instead of your gateway token, even with `CLAUDE_CODE_SKIP_BEDROCK_AUTH` set.

> [tab] Bash or Zsh
>
> ```bash theme={null}
> export ANTHROPIC_BEDROCK_BASE_URL=https://llm-gateway.example.com/bedrock
> export CLAUDE_CODE_SKIP_BEDROCK_AUTH=1
> export CLAUDE_CODE_USE_BEDROCK=1
> ```

> [tab] PowerShell
>
> ```powershell theme={null}
> $env:ANTHROPIC_BEDROCK_BASE_URL = "https://llm-gateway.example.com/bedrock"
> $env:CLAUDE_CODE_SKIP_BEDROCK_AUTH = "1"
> $env:CLAUDE_CODE_USE_BEDROCK = "1"
> ```
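
For a gateway that also issues its own bearer token, the full Bash setup might look like this sketch. The URL and token are placeholders for the values your gateway team gives you.

```bash theme={null}
# Placeholder URL and token; replace them with your gateway's values.
export ANTHROPIC_BEDROCK_BASE_URL=https://llm-gateway.example.com/bedrock
export CLAUDE_CODE_USE_BEDROCK=1

# Keep skip-auth set, or Claude Code removes the gateway's Authorization header.
export CLAUDE_CODE_SKIP_BEDROCK_AUTH=1
export ANTHROPIC_AUTH_TOKEN=sk-gateway-key

# If this variable were set, its value would be sent instead of the gateway token.
unset AWS_BEARER_TOKEN_BEDROCK
```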

#### Google Cloud's Agent Platform

Replace the project ID and region with your own values. Claude Code includes both in the path of each request it sends to the gateway:

> [tab] Bash or Zsh
>
> ```bash theme={null}
> export ANTHROPIC_VERTEX_BASE_URL=https://llm-gateway.example.com/vertex
> export ANTHROPIC_VERTEX_PROJECT_ID=your-gcp-project-id
> export CLAUDE_CODE_SKIP_VERTEX_AUTH=1
> export CLAUDE_CODE_USE_VERTEX=1
> export CLOUD_ML_REGION=us-east5
> ```

> [tab] PowerShell
>
> ```powershell theme={null}
> $env:ANTHROPIC_VERTEX_BASE_URL = "https://llm-gateway.example.com/vertex"
> $env:ANTHROPIC_VERTEX_PROJECT_ID = "your-gcp-project-id"
> $env:CLAUDE_CODE_SKIP_VERTEX_AUTH = "1"
> $env:CLAUDE_CODE_USE_VERTEX = "1"
> $env:CLOUD_ML_REGION = "us-east5"
> ```

The block covers routing and authentication. The region overrides and model pins from the [Agent Platform setup](/docs/en/google-vertex-ai#4-configure-claude-code) apply through a gateway as well:

* **Per-model regions**: if your gateway serves some models from a region other than `CLOUD_ML_REGION`, set the matching `VERTEX_REGION_CLAUDE_*` variable for each, for example `VERTEX_REGION_CLAUDE_4_6_SONNET=europe-west1`. The [environment variables reference](/docs/en/env-vars) lists the exact names.
* **Model versions**: pin `ANTHROPIC_DEFAULT_OPUS_MODEL`, `ANTHROPIC_DEFAULT_SONNET_MODEL`, and `ANTHROPIC_DEFAULT_HAIKU_MODEL` as in [Pin model versions](/docs/en/google-vertex-ai#5-pin-model-versions). Setting `ANTHROPIC_DEFAULT_HAIKU_MODEL` also moves background tasks such as session titles to that model, and that section explains which model runs them otherwise.
* **Model capabilities**: if you pin a model ID that your Claude Code version doesn't recognize, features such as effort levels or extended thinking can stay disabled on it. Declare what the model supports with [`ANTHROPIC_DEFAULT_OPUS_MODEL_SUPPORTED_CAPABILITIES`](/docs/en/model-config#customize-pinned-model-display-and-capabilities) and its Sonnet and Haiku counterparts.
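
As a sketch, a region override and model pins can be exported alongside the routing variables. The three model IDs are hypothetical placeholders; use the IDs your gateway serves.

```bash theme={null}
# Most models use the default region; this Sonnet model is served from another one.
export CLOUD_ML_REGION=us-east5
export VERTEX_REGION_CLAUDE_4_6_SONNET=europe-west1

# Hypothetical placeholder IDs; replace them with the model IDs your gateway serves.
export ANTHROPIC_DEFAULT_OPUS_MODEL=your-opus-model-id
export ANTHROPIC_DEFAULT_SONNET_MODEL=your-sonnet-model-id
# Pinning Haiku also moves background tasks such as session titles to this model.
export ANTHROPIC_DEFAULT_HAIKU_MODEL=your-haiku-model-id
```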

#### Microsoft Foundry

Put the gateway's credential in `ANTHROPIC_FOUNDRY_API_KEY`, which Claude Code sends to the gateway as the `x-api-key` header. For a gateway that expects a bearer token, set [`ANTHROPIC_FOUNDRY_AUTH_TOKEN`](/docs/en/env-vars) instead. Claude Code sends that value as the `Authorization: Bearer` header, and it takes precedence over `ANTHROPIC_FOUNDRY_API_KEY` when both are set.

For a gateway that injects its own `Authorization` header, set `CLAUDE_CODE_SKIP_FOUNDRY_AUTH=1` and leave both credential variables unset. Claude Code then sends requests without an Azure credential and preserves the `Authorization` header you supply, for example through `ANTHROPIC_CUSTOM_HEADERS`.

> [tab] Bash or Zsh
>
> ```bash theme={null}
> export ANTHROPIC_FOUNDRY_BASE_URL=https://llm-gateway.example.com/foundry
> export ANTHROPIC_FOUNDRY_API_KEY=sk-gateway-key
> export CLAUDE_CODE_USE_FOUNDRY=1
> ```

> [tab] PowerShell
>
> ```powershell theme={null}
> $env:ANTHROPIC_FOUNDRY_BASE_URL = "https://llm-gateway.example.com/foundry"
> $env:ANTHROPIC_FOUNDRY_API_KEY = "sk-gateway-key"
> $env:CLAUDE_CODE_USE_FOUNDRY = "1"
> ```
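
The bearer-token and skip-auth variants change only the credential lines. This sketch wraps each variant in a hypothetical function so you can run the one your gateway needs; the URL is a placeholder.

```bash theme={null}
# Hypothetical helpers, not part of Claude Code. The URL is a placeholder.
export ANTHROPIC_FOUNDRY_BASE_URL=https://llm-gateway.example.com/foundry
export CLAUDE_CODE_USE_FOUNDRY=1

# The gateway expects a bearer token. Usage: foundry_bearer TOKEN
foundry_bearer() {
  unset ANTHROPIC_FOUNDRY_API_KEY CLAUDE_CODE_SKIP_FOUNDRY_AUTH
  export ANTHROPIC_FOUNDRY_AUTH_TOKEN="$1"
}

# No Azure credential: leave both credential variables unset.
foundry_skip_auth() {
  unset ANTHROPIC_FOUNDRY_API_KEY ANTHROPIC_FOUNDRY_AUTH_TOKEN
  export CLAUDE_CODE_SKIP_FOUNDRY_AUTH=1
}
```

For example, run `foundry_bearer sk-gateway-key` before starting `claude`. With `foundry_skip_auth`, export any `Authorization` header you need to supply in `ANTHROPIC_CUSTOM_HEADERS`.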

#### Claude Platform on AWS

Replace the workspace ID with your own. See [Claude Platform on AWS](/docs/en/claude-platform-on-aws) for the workspace ID.

> [tab] Bash or Zsh
>
> ```bash theme={null}
> export ANTHROPIC_AWS_BASE_URL=https://llm-gateway.example.com/anthropic-aws
> export ANTHROPIC_AWS_WORKSPACE_ID=wrkspc_01ABCDEFGHIJKLMN
> export CLAUDE_CODE_SKIP_ANTHROPIC_AWS_AUTH=1
> export CLAUDE_CODE_USE_ANTHROPIC_AWS=1
> ```

> [tab] PowerShell
>
> ```powershell theme={null}
> $env:ANTHROPIC_AWS_BASE_URL = "https://llm-gateway.example.com/anthropic-aws"
> $env:ANTHROPIC_AWS_WORKSPACE_ID = "wrkspc_01ABCDEFGHIJKLMN"
> $env:CLAUDE_CODE_SKIP_ANTHROPIC_AWS_AUTH = "1"
> $env:CLAUDE_CODE_USE_ANTHROPIC_AWS = "1"
> ```

#### Confirm the provider route

Start `claude` from the shell where you set the block and run `/status`. With the Amazon Bedrock block, the **Status** tab shows rows like these:

```text theme={null}
API provider: Amazon Bedrock
Bedrock base URL: https://llm-gateway.example.com/bedrock
AWS auth skipped
```

The other blocks produce the same rows under their provider's names, for example `Vertex base URL` and `GCP auth skipped` for Google Cloud's Agent Platform; the Microsoft Foundry block shows an auth skipped row only if you set `CLAUDE_CODE_SKIP_FOUNDRY_AUTH`. If you also route through a corporate proxy, a `Proxy` row shows the proxy URL. If the base URL row is missing, the variable didn't reach the session.

## Troubleshoot gateway errors

These are the most common errors when running Claude Code through a gateway, with the cause and the fix for each:

| Error | Cause | Fix |
| :- | :- | :- |
| A startup warning naming two credential sources and ending in `auth may not work as expected`. Older versions show `Auth conflict: Both a token (SOURCE) and an API key (SOURCE) are set` instead. | Two credential sources are set | Follow the step that the warning lists for the credential you want to use |
| `401` errors naming an invalid or unrecognized token, such as LiteLLM's `Invalid proxy server token passed` | The credential isn't one the gateway issued, or it's in a header the gateway doesn't read | Check which variable your credential kind needs in the [credential table](#set-the-credential-variable). If the key was revoked, regenerate it at the gateway |
| `Your apiKeyHelper script is failing`, or `apiKeyHelper failed:` on stderr in non-interactive mode | The command in the [`apiKeyHelper`](/docs/en/settings-reference#apikeyhelper) setting didn't produce a usable key, so requests carry a placeholder key | Run the command directly to see why it fails, and re-authenticate with your credential provider if it reports an expired session; see [the error reference](/docs/en/errors#your-apikeyhelper-script-is-failing) |
| `Connection refused — a firewall or proxy may be blocking it (ConnectionRefused)` when nothing answers at the address, or `Can't reach the API server — check your internet or DNS (ENOTFOUND)` when the hostname doesn't resolve, often after a silent pause while Claude Code [retries with backoff](/docs/en/errors#automatic-retries). The code in parentheses varies; [Unable to connect to API](/docs/en/errors#unable-to-connect-to-api) covers the code spellings and the earlier wording | Nothing answered at the base URL: the address is wrong, or a VPN or firewall blocks the path to the gateway | Run the [curl test above](#verify-the-connection), which fails immediately with the same cause, and confirm the URL and network path with your gateway team |
| `API returned an empty or malformed response (HTTP 200)` | The gateway or an intermediate proxy returned a non-API response, often an HTML error or login page | Test with the [curl request above](#verify-the-connection); fix the gateway route that answers with something other than a Claude API response. [The error reference](/docs/en/errors#api-returned-an-empty-or-malformed-response) explains the detail the message reports |
| `400` errors naming `context_management`, `Extra inputs are not permitted`, or other unrecognized fields | The gateway forwards requests to an upstream that rejects fields Claude Code sends to Anthropic-format endpoints | Set `CLAUDE_CODE_DISABLE_EXPERIMENTAL_BETAS=1`, which suppresses most pre-release fields; see [feature pass-through](/docs/en/llm-gateway-protocol#feature-pass-through). Some betas aren't gated by this flag; for those, set the matching `CLAUDE_CODE_USE_*` provider variable so Claude Code sends only what that provider accepts. For steps that depend on which field the message names, see [Extra inputs are not permitted](/docs/en/errors#extra-inputs-are-not-permitted) |
| `400` errors naming `thinking` or `adaptive`, such as `Input tag 'adaptive' found` | The upstream model build doesn't accept adaptive reasoning, which Claude Code requests for Claude Opus 4.6, Claude Sonnet 4.6, Claude Haiku 5.5, Claude Fable 5, and later models | Upgrade the gateway's upstream. On Opus 4.6 and Sonnet 4.6, you can set `CLAUDE_CODE_DISABLE_ADAPTIVE_THINKING=1` instead. The [model configuration](/docs/en/model-config) capability variables apply only to provider configurations such as `CLAUDE_CODE_USE_BEDROCK` and `CLAUDE_CODE_USE_VERTEX`; they don't apply behind an `ANTHROPIC_BASE_URL` gateway |
| `400` errors stating a context or token limit in the gateway's own words, such as `prompt token count of N exceeds the limit of M` | The gateway enforces a smaller context than the model's native window and rewrites the upstream error. When Claude Code doesn't recognize the rewritten error as a [too-long error](/docs/en/errors#prompt-is-too-long), it doesn't compact and retry automatically | To recover the session, run [`/rewind`](/docs/en/checkpointing#rewind-and-summarize), select the prompt that first returned the error, and restore the conversation. Then clear the input and run `/compact`. If that fails too, rewind further. To prevent the error, set `CLAUDE_CODE_AUTO_COMPACT_WINDOW` to the gateway's limit. The minimum value is 100,000 tokens. Also set `CLAUDE_CODE_MAX_OUTPUT_TOKENS` below the gateway model's output limit |
| `400` errors on every request, in the gateway's own words rejecting a tool's input schema or its `pattern`, on Claude Code v2.1.265 through v2.1.267 | In a gradual rollout on those versions, the [Artifact tool](/docs/en/artifacts#availability) schema carries a regular expression with `\p{...}` Unicode character classes. The Anthropic API accepts it, but a gateway or upstream that checks each tool schema's `pattern` with its own regex engine rejects the whole request | Update to v2.1.268 or later, which doesn't send the regular expression. On an affected version, [turn artifacts off](/docs/en/artifacts#disable-artifacts), which removes the tool and its schema from requests |
| `400` errors on every request, in the gateway's own words rejecting an unrecognized tool type, such as `Input tag 'advisor_20260301'`, on Claude Code v2.1.275 | In a gradual rollout on that version, requests carry an [advisor tool](/docs/en/advisor) entry even with the advisor off. The Anthropic API accepts it, but a gateway or upstream that validates tool types rejects the whole request; one that [forwards request body fields unchanged](/docs/en/llm-gateway-protocol#forward-as-open-lists) passes it through unaffected. The entry is a declaration that carries no conversation content | Update to v2.1.276 or later, which doesn't send the entry behind an `ANTHROPIC_BASE_URL` gateway unless you turn the advisor on. On v2.1.275, set [`CLAUDE_CODE_DISABLE_ADVISOR_TOOL=1`](/docs/en/env-vars), which removes the entry from requests |
| Models missing from the `/model` picker | Gateway model names aren't in Claude Code's built-in list, or Claude Code is showing a [`modelPicker`](/docs/en/settings-reference#modelpicker) lineup that replaces the built-in options | Enable [gateway model discovery](#add-gateway-models-to-the-model-picker) for IDs that contain `claude` or `anthropic`, or add names with the [model configuration](/docs/en/model-config) variables. If Claude Code shows a replacing `modelPicker` lineup, add the gateway models to it, or ask your administrator to add them when managed settings supply it |
| `/fast` reports `Fast mode unavailable due to network connectivity issues` while inference requests work | The [fast mode](/docs/en/fast-mode) availability check goes directly to `api.anthropic.com` and doesn't follow `ANTHROPIC_BASE_URL`, so blocked direct egress fails the check | Allowlist `api.anthropic.com` if egress is blocked, or set a skip variable. See [use fast mode behind proxies and LLM gateways](/docs/en/fast-mode#use-fast-mode-behind-proxies-and-llm-gateways) |
| `/fast` reports `Fast mode is currently unavailable` in a session that authenticates with a gateway-issued key in `ANTHROPIC_API_KEY` | While `ANTHROPIC_BASE_URL` points at your gateway and the key isn't in the format of an Anthropic API key, Claude Code doesn't send the [fast mode](/docs/en/fast-mode) availability check. Without an earlier successful check cached, it treats fast mode as unavailable | Set `CLAUDE_CODE_SKIP_FAST_MODE_NETWORK_ERRORS=1`; see [use fast mode behind proxies and LLM gateways](/docs/en/fast-mode#use-fast-mode-behind-proxies-and-llm-gateways) |
| `/fast` reports `Fast mode has been disabled by your organization` in a session authenticated with `ANTHROPIC_AUTH_TOKEN`, even though the organization has fast mode enabled | The availability check requires a claude.ai login or an API key; with only a bearer token, Claude Code treats fast mode as disabled without sending the check | Set `CLAUDE_CODE_SKIP_FAST_MODE_ORG_CHECK=1`; see [use fast mode behind proxies and LLM gateways](/docs/en/fast-mode#use-fast-mode-behind-proxies-and-llm-gateways) |
| `/feedback` saves a local file in a session that uses `ANTHROPIC_BASE_URL` with a gateway credential | Behind a gateway, `ANTHROPIC_AUTH_TOKEN` and a key that isn't in the format of an Anthropic API key aren't Anthropic credentials. Without an Anthropic credential, Claude Code writes the report to a local archive under `~/.claude/feedback-bundles/` instead of sending it | Send the file to your Anthropic account representative or attach it to a support request. See [telemetry services](/docs/en/data-usage#telemetry-services) |
| `User OAuth refresh failed (HTTP 404)` on Claude Code v2.1.358 or earlier | You [signed in without an API key](/docs/en/authentication#sign-in-without-an-api-key). Those versions ask the gateway to renew that sign-in, and a gateway that only serves models can't | [Update](/docs/en/setup#update-claude-code) to v2.1.359 or later, which renews the sign-in at `platform.claude.com`. If your release channel doesn't have that version yet, [set a credential that your gateway accepts](#set-the-credential-variable) to override the sign-in |
| `This sign-in renews at https://platform.claude.com, even with ANTHROPIC_BASE_URL set. Allow it on your network` | You [signed in without an API key](/docs/en/authentication#sign-in-without-an-api-key), and Claude Code can't reach `platform.claude.com`, where it renews that sign-in | Allow `platform.claude.com` on your network. If you can't, [set a credential that your gateway accepts](#set-the-credential-variable) to override the sign-in |
| Claude Code asks you to log in after the [curl test](#verify-the-connection) succeeds | The CLI has no credential of its own. In an interactive session, an `env` block in a project's `.claude/settings.json` or `.claude/settings.local.json` applies only after the first-run wizard and [trust prompt](/docs/en/permissions#what-runs-before-you-trust-a-folder) | Set `ANTHROPIC_AUTH_TOKEN` somewhere Claude Code reads before first-run setup: a shell export, the `env` block in `~/.claude/settings.json`, or managed settings. If your gateway reads the `x-api-key` header, add the [`apiKeyHelper` setting](#rotate-credentials-with-apikeyhelper) to `~/.claude/settings.json` or managed settings instead |
| `ANTHROPIC_API_KEY` is set but ignored, with no prompt | The key needs a one-time approval in interactive sessions, and a previously declined key is ignored without asking again | Enable it under `/config` with the `Use custom API key` option |
| `This machine's managed settings require a first-party login`, or [`Administrator policy requires a Cloud gateway sign-in`](/docs/en/errors#administrator-policy-requires-a-cloud-gateway-sign-in) when managed settings set `forceLoginMethod` to `"gateway"` or also set `forceLoginGatewayUrl` | Managed settings include `forceLoginMethod` or `forceLoginOrgUUID`, which can't coexist with `ANTHROPIC_API_KEY`, `ANTHROPIC_AUTH_TOKEN`, or `apiKeyHelper` | To use gateway credentials, your administrator must remove `forceLoginMethod`, `forceLoginOrgUUID`, and `forceLoginGatewayUrl` from managed settings. Otherwise, remove the gateway credential and use the sign-in the managed settings require. The two can't be combined |
| `403` with an HTML body such as `403 Forbidden`, when the gateway's own logs show no request received | A web application firewall or reverse proxy in front of the gateway blocked the request body before it reached the gateway. Claude Code prompts include XML-style tags and source code that match cross-site-scripting body rules, so a short curl test passes while a real session doesn't | Exempt the gateway's `/v1/messages` path from request-body inspection. On AWS WAF this is the `CrossSiteScripting_Body` managed rule; on nginx with ModSecurity it is the equivalent OWASP CRS body rules |
| Certificate or TLS errors such as `SSL certificate verification failed` or `Self-signed certificate detected`, when the [curl test](#verify-the-connection) succeeds | Claude Code's runtime isn't trusting the same certificate authority that `curl` uses. Common behind corporate TLS-inspection proxies | Set `NODE_EXTRA_CA_CERTS` to the CA bundle path; see [CA certificate store](/docs/en/network-config#ca-certificate-store) |
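
Several rows in the table differ only in how the request fails: at DNS, at the connection, at TLS, or with a particular HTTP status. This sketch sends one small request and maps the result to the likely row. `probe` and `classify` are hypothetical helpers, and the sketch assumes your gateway reads a bearer token from `ANTHROPIC_AUTH_TOKEN`.

```bash theme={null}
# Hypothetical helper: map a curl exit code, HTTP status, and content type to a likely cause.
classify() {
  local rc=$1 code=$2 ctype=$3
  case $rc in
    0) ;;  # curl got an HTTP response; inspect it in the next case block
    6) echo "dns: hostname doesn't resolve"; return ;;
    7) echo "connect: nothing answered at the base URL"; return ;;
    60) echo "tls: certificate not trusted"; return ;;
    *) echo "curl failed with exit code $rc"; return ;;
  esac
  case "$code $ctype" in
    "200 application/json"*) echo "ok" ;;
    "200 "*) echo "non-api: HTTP 200 without a JSON body" ;;
    "401 "*) echo "auth: credential rejected" ;;
    "403 text/html"*) echo "waf: likely blocked in front of the gateway" ;;
    "400 "*) echo "request: read the error body for the rejected field or limit" ;;
    *) echo "other: HTTP $code" ;;
  esac
}

# Hypothetical helper: send one message and classify the result.
# The text isn't JSON-escaped, so avoid quotes and backslashes in it.
probe() {
  local model=$1 text=$2 out rc=0
  # Assumption: the gateway reads a bearer token rather than x-api-key.
  out=$(curl -s --max-time 30 -o /dev/null -w '%{http_code} %{content_type}' \
    "$ANTHROPIC_BASE_URL/v1/messages" \
    -H "Authorization: Bearer $ANTHROPIC_AUTH_TOKEN" \
    -H "anthropic-version: 2023-06-01" \
    -H "content-type: application/json" \
    -d "{\"model\":\"$model\",\"max_tokens\":1,\"messages\":[{\"role\":\"user\",\"content\":\"$text\"}]}") || rc=$?
  classify "$rc" "${out%% *}" "${out#* }"
}
```

Run `probe your-model-id 'hello'`, then `probe your-model-id '<script>alert(1)</script>'`, replacing the placeholder `your-model-id` with a model your gateway serves. If the first passes and the second returns an HTML `403`, request-body inspection is the likely cause.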
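
For a failing `apiKeyHelper`, running the command directly separates a non-zero exit from an empty result. This sketch does that without printing the key. `check_helper` is a hypothetical helper, and running the command through `sh -c` is an assumption about how to approximate Claude Code's invocation.

```bash theme={null}
# Hypothetical helper: run an apiKeyHelper command and summarize the result.
check_helper() {
  local key rc=0
  # Assumption: sh -c approximates how the setting's command is run.
  # Only stdout is captured, so error messages still reach the terminal.
  key=$(sh -c "$1") || rc=$?
  if [ "$rc" -ne 0 ]; then
    echo "helper exited with code $rc"
  elif [ -z "$key" ]; then
    echo "helper printed nothing on stdout"
  else
    echo "helper printed ${#key} characters"
  fi
}

# Stand-in command; replace it with the value of your apiKeyHelper setting.
check_helper 'echo sk-gateway-key'  # prints "helper printed 14 characters"
```

A non-empty result doesn't prove the gateway accepts the key, only that the command produced output.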
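
For a gateway that enforces a smaller context than the model's native window, this sketch sets both preventive variables and checks the 100,000-token minimum. The two limits and the 1,024-token margin are hypothetical values, so get the real limits from your gateway team.

```bash theme={null}
# Hypothetical limits; replace them with your gateway's values.
gateway_context_limit=128000
gateway_output_limit=16384

# CLAUDE_CODE_AUTO_COMPACT_WINDOW has a minimum of 100,000 tokens.
if [ "$gateway_context_limit" -lt 100000 ]; then
  echo "gateway limit is below the 100,000-token minimum" >&2
else
  export CLAUDE_CODE_AUTO_COMPACT_WINDOW=$gateway_context_limit
fi

# Stay below the output limit; the 1,024-token margin is an arbitrary choice.
export CLAUDE_CODE_MAX_OUTPUT_TOKENS=$((gateway_output_limit - 1024))
```

If the gateway's limit is below the minimum, the variable can't match it, and you may need to run `/compact` yourself before the conversation reaches the limit.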

If Claude Code repeatedly prompts you to log in after you remove the gateway configuration, the cause is usually credential storage rather than the gateway; see [authentication errors](/docs/en/errors#authentication-errors).
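
To rule out leftover gateway configuration first, this sketch lists the gateway variable names and `apiKeyHelper` entries that remain in your shell and settings files, without printing their values. `find_leftovers` is a hypothetical helper, and it doesn't read managed settings or provider-specific variables.

```bash theme={null}
# Hypothetical helper: list gateway setting names still present.
find_leftovers() {
  local name file match
  # Exported variables that a new claude process would inherit.
  for name in ANTHROPIC_BASE_URL ANTHROPIC_AUTH_TOKEN ANTHROPIC_API_KEY; do
    if printenv "$name" >/dev/null; then
      echo "env: $name"
    fi
  done
  # Matching names in each settings file that exists.
  for file in "$@"; do
    [ -f "$file" ] || continue
    { grep -oE 'ANTHROPIC_(BASE_URL|AUTH_TOKEN|API_KEY)|apiKeyHelper' "$file" || true; } |
      sort -u |
      while read -r match; do echo "$file: $match"; done
  done
}

# Run from the project root so the relative paths resolve.
find_leftovers ~/.claude/settings.json .claude/settings.json .claude/settings.local.json
```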

## Related resources

* [LLM gateways overview](/docs/en/llm-gateway): what a gateway is and how it interacts with claude.ai subscriptions
* [Roll out an LLM gateway for your organization](/docs/en/llm-gateway-rollout): the admin-facing checklist for deploying and distributing gateway configuration
* [Gateway compatibility guide](/docs/en/llm-gateway-protocol): what Claude Code sends to a gateway, including the headers and fields the gateway must forward
* [Settings](/docs/en/settings): where settings files live and how the `env` block is read
* [Authentication](/docs/en/authentication): how credential variables, `apiKeyHelper`, and OAuth login interact