# Claude Code gateway compatibility guide
Source: https://code.claude.com/docs/en/llm-gateway-protocol

Keep an LLM gateway compatible with Claude Code: the endpoints it calls, the headers and body fields to forward, and what breaks when they're stripped.

This page documents the requests Claude Code sends to a gateway, including the endpoints it calls, the headers and body fields the gateway must forward, and which features stop working when it doesn't. It is written for operators configuring a gateway product to work with Claude Code.

The [Claude apps gateway](/docs/en/claude-apps-gateway), Anthropic's self-hosted gateway, serves its own endpoint reference at `GET /protocol`, covering that gateway's sign-in, inference, managed settings, model discovery, and telemetry endpoints.

> [!NOTE]
>
> * To roll out an existing or third-party gateway for your organization, see [Roll out an LLM gateway](/docs/en/llm-gateway-rollout)
> * If you're an individual developer authenticating Claude Code to a gateway with a credential you were given, see [Connect Claude Code to an LLM gateway](/docs/en/llm-gateway-connect)

## API formats

A gateway must expose at least one of the following API formats to Claude Code clients.

| Format | Selected by | Endpoints | Forward unchanged |
| :- | :- | :- | :- |
| Anthropic Messages | `ANTHROPIC_BASE_URL` | `/v1/messages`, `/v1/messages/count_tokens` (optional) | `anthropic-beta` and `anthropic-version` request headers, plus `Authorization` when a [claude.ai login](#request-headers) authenticates the request to Anthropic |
| Amazon Bedrock InvokeModel | `ANTHROPIC_BEDROCK_BASE_URL` with `CLAUDE_CODE_USE_BEDROCK=1` | `/model/{model}/invoke`, `/model/{model}/invoke-with-response-stream`, `/model/{model}/count-tokens` (optional) | `anthropic_beta` and `anthropic_version` request body fields |
| Google Cloud's Agent Platform rawPredict | `ANTHROPIC_VERTEX_BASE_URL` with `CLAUDE_CODE_USE_VERTEX=1` | `:rawPredict`, `:streamRawPredict`, `count-tokens:rawPredict` (optional) | `anthropic-beta` and `anthropic-version` request headers, and the `anthropic_version` request body field |

> [!NOTE]
>
> Google Cloud's Agent Platform is Google Cloud's Claude endpoint, formerly Vertex AI. Its variable names keep the `VERTEX` spelling.

### Foundry and Claude Platform on AWS

Microsoft Foundry and the [Claude Platform on AWS](/docs/en/claude-platform-on-aws) implement the Anthropic Messages format. Claude Code routes to them through their own variables, `ANTHROPIC_FOUNDRY_BASE_URL` and `ANTHROPIC_AWS_BASE_URL`, but a gateway fronting either implements the Anthropic Messages row in [API formats](#api-formats). A gateway fronting the Claude Platform on AWS must also forward the `anthropic-workspace-id` header, which [that platform requires on every request](/docs/en/claude-platform-on-aws#2-configure-claude-code).

### Optional endpoints and startup traffic

The token-counting endpoints are optional. If you omit them, Claude Code estimates context usage from character counts.

On a [Claude apps gateway](/docs/en/claude-apps-gateway), Claude Code can respond to a `501` from token counting by sending a billed model request to get the count. It sends the billed request in these sessions:

* Sessions signed in through `/login`
* Claude Desktop sessions, when the gateway policy has [`code` settings](/docs/en/claude-apps-gateway-config#choose-cli-or-code)

When routing requests, match on the path, not the full URL, because requests can carry a query string or a method suffix:

* Inference requests post to `/v1/messages?beta=true`
* Method suffixes for Google Cloud's Agent Platform attach to the publisher model path, as in `/projects/{project}/locations/{location}/publishers/anthropic/models/{model}:streamRawPredict`

Your gateway also receives these requests, depending on its API format:

* **Anthropic Messages**: a `HEAD /api/hello` connection-warming probe at startup, which the gateway can reject. Claude Code skips the probe when an HTTP proxy or client certificate is configured
* **Amazon Bedrock**: a `GET /inference-profiles?type=SYSTEM_DEFINED` request, plus `GET /inference-profiles/{profile}` lookups when the configured model is an inference profile
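
The path-matching rule and the extra requests above can be sketched as a small route table. This is a minimal sketch, assuming the gateway is mounted at the URL root, that inference and token-counting calls use `POST`, and that any slash inside a model ID arrives percent-encoded. The `classify` function and its labels are hypothetical.

```python
import re
from urllib.parse import urlsplit

# (method, path pattern, label). The labels are hypothetical names for this sketch.
# Assumptions: gateway mounted at the root, slashes in model IDs percent-encoded.
ROUTES = [
    ("POST", r"/v1/messages", "inference"),
    ("POST", r"/v1/messages/count_tokens", "count_tokens"),
    ("POST", r"/model/[^/]+/invoke(-with-response-stream)?", "inference"),
    ("POST", r"/model/[^/]+/count-tokens", "count_tokens"),
    # Listed before the generic model pattern, which would also match this path.
    ("POST", r".*/publishers/anthropic/models/count-tokens:rawPredict", "count_tokens"),
    ("POST", r".*/publishers/anthropic/models/[^/]+:(rawPredict|streamRawPredict)", "inference"),
    ("HEAD", r"/api/hello", "probe"),
    ("GET", r"/inference-profiles(/[^/]+)?", "profile_lookup"),
]


def classify(method: str, target: str) -> str:
    """Label a request by its method and path, ignoring the query string."""
    path = urlsplit(target).path
    for route_method, pattern, label in ROUTES:
        if method == route_method and re.fullmatch(pattern, path):
            return label
    return "unknown"


print(classify("POST", "/v1/messages?beta=true"))  # inference
```

Ignore the query string only for matching. Keep it on the request you forward to an Anthropic-format upstream.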

Sessions that go through a gateway aren't eligible for the HIPAA configuration. [Check how developers sign in and connect](/docs/en/hipaa-setup#check-how-developers-sign-in-and-connect) lists the sign-in and connection methods that are eligible. See also [The HIPAA configuration behind a gateway](/docs/en/llm-gateway-rollout#the-hipaa-configuration-behind-a-gateway).

The [fast mode](/docs/en/fast-mode) availability check and the [WebFetch domain safety check](/docs/en/data-usage#webfetch-domain-safety-check) call `api.anthropic.com` directly. On a network that blocks direct egress to that host, fast mode can report a connectivity error while inference through the gateway keeps working. To restore fast mode, see [Use fast mode behind proxies and LLM gateways](/docs/en/fast-mode#use-fast-mode-behind-proxies-and-llm-gateways).

### Streaming

Claude Code reads each streaming inference response event by event as it arrives, so the way your gateway relays the stream affects what the user sees:

* If your gateway buffers a response until it is complete, Claude Code stalls.
* Claude Code expects each response's full event sequence, in order, through the final `message_delta` and `message_stop` events. If the body ends cleanly after a content block has started but before that final `message_delta`, Claude Code treats the response as a dropped connection. [The response above may be incomplete](/docs/en/errors#the-response-above-may-be-incomplete) describes what the user sees then, and [Automatic retries](/docs/en/errors#automatic-retries) says when Claude Code re-issues the request instead.
* When an Amazon Bedrock guardrail blocks a reply, the events Bedrock sends can reference a content block whose `content_block_stop` already arrived, and Claude Code relies on receiving them as sent. [AWS Guardrails](/docs/en/amazon-bedrock#aws-guardrails) describes how that reply ends.
* Claude Code aborts a streaming response once no bytes reach it for longer than its [streaming idle timeout](/docs/en/network-config#streaming-idle-watchdogs). During a long thinking pause, the upstream's SSE `ping` events can be the only bytes on the stream, so a gateway that strips or buffers them can trip that timeout partway through a response. A gateway that translates from an upstream without pings, such as Amazon Bedrock's binary event stream, has the same gap unless it emits its own `ping` events.
* On the [Amazon Bedrock InvokeModel format](#api-formats), Claude Code reads the `/model/{model}/invoke-with-response-stream` response as the binary `application/vnd.amazon.eventstream` body Bedrock returns, and can't parse it once a gateway converts it to server-sent events or rewrites that `Content-Type` header. [Streaming errors behind a gateway or proxy](/docs/en/amazon-bedrock#streaming-errors-behind-a-gateway-or-proxy) describes what the user sees then.
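
One way for a translating gateway to close the idle gap is to relay each event as soon as it arrives and emit a `ping` whenever the upstream goes quiet. This is a minimal sketch, assuming `events` yields complete, already-translated SSE events as bytes and that the `ping` payload has the shape shown. The function names and `idle_seconds` are hypothetical, and the interval should be well below the client's streaming idle timeout.

```python
import asyncio

# Assumed SSE encoding of a ping event.
PING = b'event: ping\ndata: {"type": "ping"}\n\n'


async def _next_event(iterator):
    """Return the next upstream event, or None when the stream ends."""
    try:
        return await iterator.__anext__()
    except StopAsyncIteration:
        return None


async def relay_with_pings(events, idle_seconds: float):
    """Hypothetical relay: yield events in order, adding pings while idle."""
    iterator = events.__aiter__()
    pending = asyncio.create_task(_next_event(iterator))
    try:
        while True:
            # asyncio.wait leaves the read running when the timeout expires.
            done, _ = await asyncio.wait({pending}, timeout=idle_seconds)
            if not done:
                yield PING
                continue
            event = pending.result()  # Re-raises any upstream error.
            if event is None:
                return
            yield event
            pending = asyncio.create_task(_next_event(iterator))
    finally:
        # Stop the outstanding read if the relay is closed early.
        pending.cancel()
```

Because the input is whole events, a ping never lands in the middle of one. Don't use this on the Amazon Bedrock InvokeModel format, where the binary body must pass through as Bedrock returns it.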

### Format mismatch with the upstream

Which format the client speaks determines what your gateway receives. The common failure mode is a mismatch between the format the client sends to your gateway and the format the upstream provider behind it accepts.

* When the client speaks the Amazon Bedrock or Google Cloud's Agent Platform format, Claude Code sends only the subset of its full capability set that those providers accept
* When the client speaks the Anthropic Messages format, Claude Code sends the full set, even if your gateway forwards to an Amazon Bedrock or Google Cloud's Agent Platform upstream

Bridging that difference is your gateway's job. [Feature pass-through](#feature-pass-through) describes what breaks when the gateway doesn't bridge it.

If your upstream is Amazon Bedrock or Google Cloud's Agent Platform, you can avoid the bridging by exposing that provider's format instead. [Route to a cloud provider through a gateway](/docs/en/llm-gateway-connect#route-to-a-cloud-provider-through-a-gateway) shows the client configuration for that format.

#### Keep auto mode's server-side review when you forward to Amazon Bedrock

To keep auto mode's [server-side classifier review](/docs/en/permission-modes#server-side-classifier-review) when your gateway accepts the Anthropic Messages format and forwards to Amazon Bedrock, send the requests to Bedrock's [InvokeModel API](#api-formats) or [Mantle endpoint](/docs/en/amazon-bedrock#use-the-mantle-endpoint). The review isn't supported through the Converse API.

To ask for the review on InvokeModel, move the `anthropic-beta` header values that Amazon Bedrock accepts, including [the review's value](#beta-header-and-body-field-pairs), into the `anthropic_beta` body field as an array. Keep the `safeguards` field in the body.
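
A minimal sketch of that step, assuming you maintain `accepted`, the set of beta values your Bedrock upstream accepts. The function name, the `some-other-beta` value, and the empty `safeguards` placeholder are hypothetical, and the rest of the Messages-to-InvokeModel translation is left out.

```python
def move_betas_to_body(beta_header: str, body: dict, accepted: set) -> dict:
    """Hypothetical helper: copy accepted header values into `anthropic_beta`."""
    values = [value.strip() for value in beta_header.split(",")]
    kept = [value for value in values if value in accepted]
    out = dict(body)  # Every body field, including `safeguards`, carries over.
    if kept:
        out["anthropic_beta"] = kept
    return out


# Assumption: the operator keeps this set in step with what Bedrock accepts.
accepted = {"dangerous-tool-use-2026-09-03"}
header = "dangerous-tool-use-2026-09-03,some-other-beta"  # Second value is made up.
print(move_betas_to_body(header, {"safeguards": {}}, accepted))
# {'safeguards': {}, 'anthropic_beta': ['dangerous-tool-use-2026-09-03']}
```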

## How the connection method changes client behavior

The way a developer connects to your gateway determines which model IDs, `anthropic-beta` values, and request fields Claude Code sends, and which defaults it applies. Your gateway sees one of three client behaviors:

* **Amazon Bedrock or Agent Platform format**: the developer sets `CLAUDE_CODE_USE_BEDROCK=1` with `ANTHROPIC_BEDROCK_BASE_URL`, or `CLAUDE_CODE_USE_VERTEX=1` with `ANTHROPIC_VERTEX_BASE_URL`, pointing at your gateway. Claude Code uses that provider's model IDs, request fields, and defaults.
* **Anthropic Messages format**: the developer sets `ANTHROPIC_BASE_URL` to your gateway. Claude Code treats the gateway as the Claude API and can't tell which upstream you forward to.
* **Claude apps gateway sign-in**: the developer signs in to a [Claude apps gateway](/docs/en/claude-apps-gateway). That gateway speaks the Anthropic Messages format but can route to any upstream, so Claude Code sends only the `anthropic-beta` values and model-capability assumptions that Amazon Bedrock and Agent Platform also accept.

### Requests and defaults by connection method

This table compares the three connection methods. It omits [Microsoft Foundry](/docs/en/microsoft-foundry) and [Claude Platform on AWS](/docs/en/claude-platform-on-aws), which Claude Code reaches through their own variables.

| Behavior | Amazon Bedrock or Agent Platform format | Anthropic Messages format | Claude apps gateway sign-in |
| :- | :- | :- | :- |
| Model IDs in requests by default | The provider's form, such as `us.anthropic.claude-opus-4-8` on Amazon Bedrock | Anthropic IDs, such as `claude-opus-4-8` | Anthropic IDs, or the provider's ID for a model that the gateway lists only by that ID. Before v2.1.354, Anthropic IDs |
| `anthropic-beta` values sent | The subset Amazon Bedrock and Agent Platform accept | The full set described under [feature pass-through](#feature-pass-through), unless the developer sets [`CLAUDE_CODE_DISABLE_EXPERIMENTAL_BETAS`](#disable-pre-release-capabilities) | The subset Amazon Bedrock and Agent Platform accept |
| Request fields for a model ID Claude Code doesn't recognize, such as a gateway alias | Thinking with a fixed budget rather than adaptive reasoning, and no effort or context management fields. Claude Code still sends [mid-conversation system messages](#feature-pass-through) | Everything current Claude models accept on the Claude API, including adaptive reasoning, effort, and context management, which an Amazon Bedrock or Agent Platform upstream can reject | Same as the Amazon Bedrock or Agent Platform format |
| One-hour [prompt cache TTL](/docs/en/prompt-caching#choose-the-ttl-yourself) when a developer opts in | Requested through the `ttl` field in `cache_control`, with no beta value | Requested through the `ttl` field plus an `extended-cache-ttl` value in `anthropic-beta`, which you must forward | Requested through the `ttl` field, with no beta value. See [One-hour prompt cache](/docs/en/claude-apps-gateway-config#one-hour-prompt-cache) |
| Model for background tasks, such as session titles, unless `ANTHROPIC_DEFAULT_HAIKU_MODEL` pins one | The default Sonnet model, or the main model once one is selected, as the [Amazon Bedrock](/docs/en/amazon-bedrock#4-pin-model-versions) and [Agent Platform](/docs/en/google-vertex-ai#5-pin-model-versions) pages describe | The main model, or the default Haiku model when `ANTHROPIC_API_KEY` or `apiKeyHelper` supplies an Anthropic Console key and `ANTHROPIC_AUTH_TOKEN` is unset | Haiku 4.5 if the gateway offers it and the [`availableModels`](/docs/en/settings-reference#availablemodels) and [`deniedModels`](/docs/en/settings-reference#deniedmodels) settings allow it, or else the newest Haiku that the gateway offers and those settings allow. With no such Haiku, the main model. From v2.1.295 through v2.1.353, Haiku 4.5 or else the main model |

For the features each connection supports and the telemetry it sends to Anthropic by default, see [Feature availability](/docs/en/feature-availability#availability-by-model-provider) and [Default behaviors by API provider](/docs/en/data-usage#default-behaviors-by-api-provider).
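
The model ID row matters most when the gateway accepts the Anthropic Messages format and forwards to Amazon Bedrock, because the client sends Anthropic IDs that the gateway has to translate. This is a minimal sketch using the two IDs from the table; `MODEL_MAP` and `bedrock_path` are hypothetical names.

```python
from urllib.parse import quote

# Hypothetical mapping from Anthropic ID to Bedrock ID, maintained by the operator.
MODEL_MAP = {"claude-opus-4-8": "us.anthropic.claude-opus-4-8"}


def bedrock_path(model: str, stream: bool) -> str:
    """Build the InvokeModel path for a model ID sent by the client."""
    if model not in MODEL_MAP:
        raise ValueError(f"no Bedrock mapping for model {model!r}")
    action = "invoke-with-response-stream" if stream else "invoke"
    # Percent-encode the ID so it stays a single path segment.
    return f"/model/{quote(MODEL_MAP[model], safe='')}/{action}"


print(bedrock_path("claude-opus-4-8", stream=False))
# /model/us.anthropic.claude-opus-4-8/invoke
```

The map needs an entry for every model the client can request, including the one it picks for background tasks.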

### Settings for unrecognized model IDs

Two client-side settings change what Claude Code assumes for a model ID it doesn't recognize, whichever connection method the developer uses:

* **Context window**: since v2.1.323, Claude Code assumes a 1M-token context window by default. To declare the real window, see [Correct the window for a gateway or custom model ID](/docs/en/model-config#correct-the-window-for-a-gateway-or-custom-model-id)
* **Capabilities**: to give a gateway alias the capabilities of the model behind it, map that model's Anthropic ID to your alias with a [`modelOverrides`](/docs/en/errors#unrecognized-model-id-on-a-request) entry in the settings you distribute. For where the `ANTHROPIC_DEFAULT_*_MODEL_SUPPORTED_CAPABILITIES` variables apply, see [feature pass-through](#feature-pass-through)
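
If you generate the settings you distribute, the capability mapping might look like this. It is a sketch that assumes `modelOverrides` is an object keyed by Anthropic ID with your alias as the value; check the linked reference for the exact schema. The helper and the `team-default` alias are hypothetical.

```python
import json


def add_model_override(settings: dict, anthropic_id: str, alias: str) -> dict:
    """Hypothetical helper: return settings with one more override entry."""
    # Assumed shape: {"modelOverrides": {<Anthropic ID>: <gateway alias>}}.
    overrides = {**settings.get("modelOverrides", {}), anthropic_id: alias}
    return {**settings, "modelOverrides": overrides}


# "team-default" stands in for your gateway's alias.
settings = add_model_override({}, "claude-opus-4-8", "team-default")
print(json.dumps(settings))
# {"modelOverrides": {"claude-opus-4-8": "team-default"}}
```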

## Request headers

Have your gateway forward these request headers to the upstream provider unchanged:

* `anthropic-version` and `anthropic-beta`
* `anthropic-workspace-id`, when the upstream is the [Claude Platform on AWS](/docs/en/claude-platform-on-aws)
* `Authorization`, when your gateway authenticates to Anthropic with the developer's claude.ai login and not a key of its own
* `X-Amzn-Bedrock-*`, such as the [Guardrail headers](/docs/en/amazon-bedrock#aws-guardrails), when the upstream is the Amazon Bedrock Invoke API

The gateway can use the `x-claude-code-*` headers and the developer's gateway credential for routing, attribution, and tracing without forwarding them.
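
These forwarding rules can be sketched as a filter over the incoming headers. This is a minimal sketch, assuming the gateway sets transport headers such as `content-type` and its own upstream credential separately. The function, its parameters, and the `example-beta` value are hypothetical.

```python
def upstream_headers(incoming: dict, bedrock_invoke: bool, use_client_login: bool) -> dict:
    """Hypothetical filter: pick the client headers to forward unchanged."""
    out = {}
    for name, value in incoming.items():
        key = name.lower()  # HTTP header names are case-insensitive.
        if key.startswith("anthropic-"):
            # Covers anthropic-version, anthropic-beta, and anthropic-workspace-id.
            out[name] = value
        elif key == "authorization" and use_client_login:
            out[name] = value
        elif key.startswith("x-amzn-bedrock-") and bedrock_invoke:
            out[name] = value
    return out


incoming = {
    "anthropic-beta": "example-beta",  # Made-up value.
    "Authorization": "Bearer gateway-token",
    "x-claude-code-session-id": "s1",
}
print(upstream_headers(incoming, bedrock_invoke=False, use_client_login=False))
# {'anthropic-beta': 'example-beta'}
```

With `use_client_login=False`, the developer's gateway credential stops at the gateway and never reaches the upstream.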

Claude Code includes these headers on API requests:

| Header | Description |
| :- | :- |
| `Authorization`, `x-api-key` | The developer's gateway credential, in one or both headers depending on which [credential variable](/docs/en/llm-gateway-connect#set-the-credential-variable) they set. With [company sign-in](/docs/en/llm-gateway-rollout#set-up-sign-in-with-company-accounts), `Authorization` carries that sign-in's token. With a claude.ai login and no gateway credential or company sign-in, `Authorization` carries the login's token |
| `anthropic-version` | API version, currently `2023-06-01`. Requests in the Amazon Bedrock format or the Google Cloud's Agent Platform format also carry the `anthropic_version` body field, whose value is the provider dialect string, not this header's value |
| `anthropic-beta` | Comma-separated capability values for the request. Forward the header verbatim; don't allowlist individual values, because the set changes with Claude Code releases. When the developer authenticates with a claude.ai login, this header also carries an OAuth capability that the upstream requires, and stripping it fails those requests with `401` |
| `x-claude-code-session-id` | A unique identifier for the current Claude Code session. Use it to aggregate all requests from one session without parsing request bodies |
| `x-claude-code-agent-id` | Identifier of the [subagent](/docs/en/sub-agents) that issued the request, present only on requests from an agent Claude Code spawned inside the session. Use it with the session ID to attribute cost to parallel agents |
| `x-claude-code-parent-agent-id` | Identifier of the agent that spawned the requesting agent, present only for nested agents |

Subagent IDs are generated fresh each time Claude Code spawns a subagent. Teammate agents, the named members of an [agent team](/docs/en/agent-teams), reuse a stable name-based ID across reconnections.
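
The session and agent headers are enough to group usage without reading request bodies. This is a minimal sketch, assuming the gateway logs each request's headers with a token total. The function, the `(session)` label, and the IDs and counts in the sample records are hypothetical.

```python
from collections import Counter


def tokens_by_agent(records) -> Counter:
    """Hypothetical rollup: sum tokens per (session ID, agent ID)."""
    totals = Counter()
    for headers, tokens in records:
        lowered = {name.lower(): value for name, value in headers.items()}
        session = lowered.get("x-claude-code-session-id", "unknown")
        # No agent ID means no spawned agent issued the request.
        agent = lowered.get("x-claude-code-agent-id", "(session)")
        totals[(session, agent)] += tokens
    return totals


# Made-up log records: (request headers, tokens used).
records = [
    ({"x-claude-code-session-id": "s1"}, 100),
    ({"x-claude-code-session-id": "s1", "x-claude-code-agent-id": "a1"}, 40),
    ({"x-claude-code-session-id": "s1", "x-claude-code-agent-id": "a1"}, 10),
]
print(tokens_by_agent(records)[("s1", "a1")])  # 50
```

Keying on both values keeps a teammate's stable name-based ID from merging usage across sessions.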

If your developers set `ANTHROPIC_CUSTOM_HEADERS`, those headers appear on requests as well. With [company sign-in](/docs/en/llm-gateway-rollout#set-up-sign-in-with-company-accounts), Claude Code drops a custom `Authorization` or `x-api-key` header.

### Gateway hint headers

Claude Code can also send routing hints: per-request facts a gateway or router can use to schedule, cache, or attribute a request. These headers require Claude Code v2.1.273 or later.

Whether a request carries them depends on where Claude Code sends it:

* Direct connection to the Anthropic API: sent by default
* Custom base URL: off by default, because a proxy that rejects unknown headers would fail the request. To receive them, set [`CLAUDE_CODE_GATEWAY_HINT_HEADERS=1`](/docs/en/env-vars) for your developers, for example in the `env` block of [managed settings](/docs/en/managed-settings)
* Any other backend, including Amazon Bedrock, Google Cloud's Agent Platform, Microsoft Foundry, and Claude Platform on AWS: sent only when `CLAUDE_CODE_GATEWAY_HINT_HEADERS=1` is set

Setting `CLAUDE_CODE_GATEWAY_HINT_HEADERS` to `0` stops the headers on every connection.

The headers exclude prompt text and file contents. Every value is printable ASCII.

| Header | Description |
| :- | :- |
| `x-claude-code-request-class` | What kind of request this is: `main` for a turn of the main conversation, `subagent` for a turn of a [subagent](/docs/en/sub-agents), `workflow` for an agent running inside a workflow, `compaction` for the summarization request that compacts a conversation, or `auxiliary` for side requests such as session titles, classifiers, and summaries. Sent on every request |
| `x-claude-code-agent-type` | The kind of subagent that issued the request: a built-in agent type name such as `Explore`, `Plan`, or `general-purpose`, or `custom` for a user-defined agent, `teammate` for an [agent team](/docs/en/agent-teams) member running in the lead's process, or `fork` for a [fork](/docs/en/sub-agents#fork-the-current-conversation). Present only on a subagent's own turns; a subagent's compaction or side requests keep the agent ID but carry no type. A user-chosen agent name is never sent |
| `x-claude-code-compaction` | Present on the request that summarizes the conversation during a [compaction](/docs/en/prompt-caching#compacting-the-conversation). The value says what triggered it: `auto` when the conversation approached the [auto-compact window](/docs/en/model-config#context-window-and-auto-compaction), `manual` for `/compact`, or `reactive` when the API rejected a request as too long. The value is also `auto` for [idle compaction](/docs/en/settings-reference#idlecompaction) in an interactive terminal session. Absent on every other request, including one that writes a summary in the background before a compaction |
| `x-claude-code-context-compacted` | Present once, on the first main-conversation request after a compaction, with the same values as `x-claude-code-compaction`. The conversation prefix before this request is no longer used, so a cache keyed on it can be dropped |
| `x-claude-code-prev-tool-durations` | Measured run time of the tool calls whose results this request carries, as `<name>=<ms>;<name>=<ms>`, for example `Bash=742;Read=9`. Sent on the next request of the same conversation after a batch of tool calls, from the main session or a subagent |
| `x-claude-code-prompt-id` | Random UUID that identifies the user prompt a request serves. Requests serving one prompt share the value, including the turns of subagents that prompt started. Requests not attributed to a prompt omit it. Use it to group a session's requests by prompt. Requires Claude Code v2.1.283 or later |
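
As an illustration, a gateway could use two of these hints to order its queue and to drop stale cache state. This is a minimal sketch, assuming a gateway-side `prefix_cache` keyed by session ID. The priority values and the function are hypothetical policy choices, not something Claude Code expects.

```python
# Hypothetical policy: a lower number is scheduled first.
PRIORITY = {"main": 0, "compaction": 0, "subagent": 1, "workflow": 1, "auxiliary": 2}
DEFAULT_PRIORITY = 0  # Used when the hint is absent or has a new value.


def apply_hints(headers: dict, prefix_cache: dict) -> int:
    """Drop the session's cached prefix after a compaction and return a priority."""
    lowered = {name.lower(): value for name, value in headers.items()}
    if "x-claude-code-context-compacted" in lowered:
        # The old conversation prefix is no longer used.
        prefix_cache.pop(lowered.get("x-claude-code-session-id"), None)
    return PRIORITY.get(lowered.get("x-claude-code-request-class"), DEFAULT_PRIORITY)


print(apply_hints({"x-claude-code-request-class": "auxiliary"}, {}))  # 2
```

The default matters because hints are off on a custom base URL until you enable them, so some requests may carry none.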

Before parsing `x-claude-code-prev-tool-durations`, check how Claude Code builds the value and what it leaves out:

* Entries: one per tool call that ran, in the order its result was collected, in whole milliseconds
* Cap: Claude Code sends at most 32 entries and 4 KB, keeping the first entries
* Parsing: split on `;`, then on `=`, and percent-decode each name
* Absence: compaction calls, side requests, and the first request of a new prompt never carry it. Don't read a missing header as a turn that ran no tools
* Times: each one excludes permission prompts and hooks, and parallel tool calls each report their own time, so the entries don't add up to the gap between requests
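
The rules above can be sketched as a short parser. The function name is hypothetical, and skipping malformed entries is an assumption about how strict you want to be.

```python
from urllib.parse import unquote


def parse_tool_durations(value):
    """Hypothetical parser: return [(tool name, ms)], or None if the header is absent."""
    if value is None:
        return None  # Unknown, which is different from "no tools ran".
    entries = []
    for item in value.split(";"):
        name, separator, ms = item.partition("=")
        if separator and ms.isdigit():  # Assumption: skip malformed entries.
            # Decode after splitting, so an encoded ; or = stays part of the name.
            entries.append((unquote(name), int(ms)))
    return entries


print(parse_tool_durations("Bash=742;Read=9"))  # [('Bash', 742), ('Read', 9)]
```

The result is a list rather than a dictionary because each call has its own entry, so the same tool name can appear more than once.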

### Managed settings checksum header

The `x-claude-code-managed-settings-checksum` header is a `sha256:` hash of the managed settings a session loaded. Use it to find machines with out-of-date settings. The header requires Claude Code v2.1.327 or later.

To receive the header at a custom `ANTHROPIC_BASE_URL` or at the proxy in front of a Claude apps gateway, set [`CLAUDE_CODE_GATEWAY_HINT_HEADERS=1`](#gateway-hint-headers) in an [admin source of managed settings](/docs/en/managed-settings#how-claude-code-combines-managed-sources).

To control which host receives the hash when you use a custom base URL, set both variables in the same managed settings file or MDM profile:

```json managed-settings.json
{
  "env": {
    "ANTHROPIC_BASE_URL": "https://llm-gateway.example.com",
    "CLAUDE_CODE_GATEWAY_HINT_HEADERS": "1"
  }
}
```

Treat the hash as sensitive, like the [`managed_settings.resolved_sha256`](/docs/en/monitoring-usage#managed-settings-resolved-event) attribute, and don't use it as a security control.
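
One way to find out-of-date machines is to compare each client's latest value with an expected one. This is a minimal sketch, assuming you take `expected` from a machine known to have current settings rather than computing the hash yourself, and that the gateway can tell clients apart, for example by credential. All names and hash values are hypothetical.

```python
def settings_status(last_seen: dict, expected: str) -> dict:
    """Hypothetical report: label each client by its latest checksum header."""
    status = {}
    for client, checksum in last_seen.items():
        if checksum is None:
            # The client may be older than v2.1.327 or lack the hint setting.
            status[client] = "unknown"
        elif checksum == expected:
            status[client] = "current"
        else:
            status[client] = "differs"
    return status


# Made-up values; None means the header was absent.
seen = {"laptop-1": "sha256:aaa", "laptop-2": "sha256:bbb", "laptop-3": None}
print(settings_status(seen, expected="sha256:aaa"))
# {'laptop-1': 'current', 'laptop-2': 'differs', 'laptop-3': 'unknown'}
```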

### Forward as open lists

Treat the headers and body fields as open lists, not closed ones. Claude Code gains capabilities over releases, and they arrive as new `anthropic-beta` values, new request body fields, and occasionally new `anthropic-*` or `x-claude-code-*` headers.

When forwarding to an Anthropic-format upstream, pass `anthropic-*` request headers and request body fields through unchanged rather than allowlisting the ones you see today. A gateway pinned to an observed list strips the next capability's header or field and breaks it on the release that introduces it.

The exception is a non-Anthropic upstream such as Amazon Bedrock or Google Cloud's Agent Platform, where bridging the schema difference is the gateway's job; see [feature pass-through](#feature-pass-through).
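
To catch an accidental allowlist before a release does, you can run an unfamiliar header and body field through your gateway's request handling in a test. This is a minimal sketch, assuming that handling can be called as a function from `(headers, body)` to `(headers, body)` with lowercase header names. The canary names and both functions are hypothetical.

```python
import copy

# Made-up canary entries that no allowlist would contain.
HEADERS = {"anthropic-version": "2023-06-01", "anthropic-canary": "1"}
BODY = {"max_tokens": 1, "canary_field": True}


def dropped_by(transform) -> list:
    """Return the header and body names that `transform` removed or changed."""
    headers, body = transform(dict(HEADERS), copy.deepcopy(BODY))
    lost = [name for name, value in HEADERS.items() if headers.get(name) != value]
    lost += [name for name, value in BODY.items() if body.get(name) != value]
    return lost


def allowlist_transform(headers, body):
    """A gateway pinned to the names it has observed so far."""
    kept_headers = {k: v for k, v in headers.items() if k == "anthropic-version"}
    kept_body = {k: v for k, v in body.items() if k == "max_tokens"}
    return kept_headers, kept_body


print(dropped_by(allowlist_transform))  # ['anthropic-canary', 'canary_field']
```

Run the check against the transform alone, because a real upstream can reject the made-up field.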

## Response headers

Claude Code reads these response headers to detect stalled streams, to decide whether and when to retry, and to show usage limits. The table lists what to return for each. Also forward error response bodies unmodified, so Claude Code's [capability-rejection recovery](#automatic-retry-and-error-forwarding) can match the upstream's error wording.

| Header | What to return and why |
| :- | :- |
| `content-type` | Return `text/event-stream` on streamed Anthropic Messages-format responses, and `application/vnd.amazon.eventstream`, unmodified, on Amazon Bedrock-format responses, where [a different type fails the request](/docs/en/amazon-bedrock#streaming-errors-behind-a-gateway-or-proxy) |
| `retry-after` | Return integer seconds rather than an HTTP date. Claude Code waits at least that long before the next [automatic retry](/docs/en/errors#automatic-retries). Outside [`CLAUDE_CODE_RETRY_WATCHDOG`](/docs/en/env-vars) sessions, a value above 60 stops the retries and shows the error at once |
| `x-should-retry` | Pass the upstream's value through unchanged. Claude Code reads this header as one input when deciding whether to retry a failed request: `true` marks the response retryable and `false` marks it not retryable. For retry counts, backoff, and which failures Claude Code retries, see [automatic retries](/docs/en/errors#automatic-retries) |
| `anthropic-ratelimit-unified-*` | Forward the upstream's values unchanged on every response. Claude Code reads them on successful responses to show usage against plan limits to developers signed in with claude.ai, and on a `429` to tell a plan limit or spend cap from a temporary throttle; see [usage limits](/docs/en/errors#usage-limits) |
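
Of these headers, `retry-after` may need rewriting when the upstream sends a date. This is a minimal sketch, assuming your HTTP server handles hop-by-hop headers. The function names and the `now` parameter are hypothetical.

```python
import math
from datetime import datetime, timezone
from email.utils import parsedate_to_datetime


def retry_after_seconds(value: str, now: datetime) -> str:
    """Return integer seconds, converting from an HTTP date when needed."""
    value = value.strip()
    if value.isdigit():
        return value
    remaining = (parsedate_to_datetime(value) - now).total_seconds()
    return str(max(0, math.ceil(remaining)))  # Round up, never go negative.


def client_response(status: int, headers: dict, body: bytes, now: datetime):
    """Hypothetical relay: only retry-after changes, and the body is untouched."""
    out = {
        name: retry_after_seconds(value, now) if name.lower() == "retry-after" else value
        for name, value in headers.items()
    }
    return status, out, body


now = datetime(2015, 10, 21, 7, 27, 30, tzinfo=timezone.utc)
print(retry_after_seconds("Wed, 21 Oct 2015 07:28:00 GMT", now))  # 30
```

Returning the status and body as received keeps the upstream's error wording intact for capability-rejection recovery.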

## System prompt attribution block

Claude Code prepends a short attribution block to the system prompt. The block contains the client name and version and a fingerprint derived from the conversation. When the block arrives unchanged as the first system block, the `api.anthropic.com` endpoint strips it before processing, so it doesn't affect first-party prompt caching.

To keep the block out of the prompt on `api.anthropic.com` without losing other system content, follow these rules:

* Forward the `system` array exactly as received, keeping the block first. If your gateway adds or moves another system block ahead of the attribution block, the model sees the attribution block and it becomes part of the prompt cache key.
* Keep the block in its own array entry, and don't convert `system` to a single string. The endpoint treats a merged block that starts with the attribution header as attribution in its entirety and drops everything merged into it, including the rest of the system prompt.
* If your gateway must reshape system content, set [`CLAUDE_CODE_ATTRIBUTION_HEADER=0`](/docs/en/env-vars) so the Claude Code CLI omits the block. Anthropic and the cloud providers' Claude endpoints read the block for attribution, so omit it at the client rather than stripping or moving it in the gateway.
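
You can test a gateway against these rules by comparing the `system` value it received with the one it forwarded. This is a minimal sketch, assuming the received value is a non-empty array whose first entry is the attribution block. The function and the placeholder block text are hypothetical.

```python
def system_problem(received: list, forwarded):
    """Hypothetical check: describe how `system` changed, or return None."""
    if forwarded == received:
        return None
    if isinstance(forwarded, str):
        return "flattened to a string"
    # Assumption: received[0] is the attribution block.
    if not forwarded or forwarded[0] != received[0]:
        return "first block moved, merged, or removed"
    return "reshaped after the first block"


# Placeholder text, not the real block contents.
received = [
    {"type": "text", "text": "<attribution block>"},
    {"type": "text", "text": "<system prompt>"},
]
injected = [{"type": "text", "text": "<gateway policy>"}] + received
print(system_problem(received, injected))  # first block moved, merged, or removed
```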

`CLAUDE_CODE_ATTRIBUTION_HEADER` exists for gateway and third-party caching compatibility, not as a privacy control: on a direct connection the full request already goes to the Anthropic API either way.

When both of these conditions are true, Claude Code keeps the block on [auto mode](/docs/en/permission-modes#eliminate-prompts-with-auto-mode) classifier requests even when you set the variable to `0`:

* The requests go to `api.anthropic.com`, with `ANTHROPIC_BASE_URL` unset or naming that host and no third-party provider selected.
* The active credential isn't an [Anthropic profile or federation credential](/docs/en/authentication#anthropic-profiles-and-federation-credentials).

## Feature pass-through

Claude Code treats an `ANTHROPIC_BASE_URL` gateway as an Anthropic-format endpoint and sends it the beta headers and request body fields it sends to `api.anthropic.com`, except a small set of diagnostics and defaults reserved for direct connections, such as the fine-grained tool streaming default covered below. That set varies by release, so don't depend on its contents.

Fine-grained tool streaming is one of the direct-connection defaults: it is off by default whenever requests route through a custom base URL, and a gateway receives it when developers set [`CLAUDE_CODE_ENABLE_FINE_GRAINED_TOOL_STREAMING=1`](/docs/en/env-vars).

### Beta header and body field pairs

Capabilities that add body fields pair them with a beta header, and the pair travels together. A gateway that strips the header while passing the body, or forwards an Anthropic-format body to an upstream with a different schema, produces `400` errors.
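
A gateway can log this mismatch on outgoing Anthropic-format requests before the upstream rejects them. This is a minimal sketch seeded with the server-side classifier review pair from the table on this page; `PAIRS` and `unpaired_fields` are hypothetical names, and beta values change across releases, so treat the result as a diagnostic rather than a filter.

```python
import json

# Hypothetical, partial map from beta value to the body field it pairs with.
PAIRS = {"dangerous-tool-use-2026-09-03": "safeguards"}


def unpaired_fields(beta_header: str, raw_body: bytes) -> list:
    """List body fields whose paired anthropic-beta value is missing."""
    values = {value.strip() for value in beta_header.split(",")}
    body = json.loads(raw_body)  # A parsed copy; the raw bytes stay untouched.
    return [field for value, field in PAIRS.items() if field in body and value not in values]


# The empty object is a placeholder for the field's real contents.
print(unpaired_fields("", b'{"safeguards": {}}'))  # ['safeguards']
```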

A gateway that rewrites or redacts request bodies for content inspection breaks the pairing the same way stripping does, so inspect without modifying. The table notes where a feature deviates from the pairing.

| Feature | Header and body pair | Symptom when broken | Remediation |
| :- | :- | :- | :- |
| [Adaptive reasoning](/docs/en/model-config#adjust-effort-level) | No beta header. Claude Code sends `thinking: {"type": "adaptive"}` for Claude Opus 4.6, Claude Sonnet 4.6, Claude Haiku 5.5, Claude Fable 5, and later models, and treats model names it doesn't recognize, such as gateway aliases, as current models that receive the field | `400` naming the `thinking` field or the `adaptive` tag when the upstream model build doesn't accept it | Upgrade the upstream. On Opus 4.6 and Sonnet 4.6, developers can set `CLAUDE_CODE_DISABLE_ADAPTIVE_THINKING=1` instead |
| [Context management](https://platform.claude.com/docs/en/build-with-claude/context-editing) | Context management beta header pairs with the `context_management` body field | `400` with `Extra inputs are not permitted`. Common when a gateway accepts Anthropic-format requests but forwards them to Amazon Bedrock. On v2.1.304 or later, Claude Code [retries on its own without the pair](#automatic-retry-and-error-forwarding) | Forward both, or set [`CLAUDE_CODE_DISABLE_EXPERIMENTAL_BETAS=1`](#disable-pre-release-capabilities) |
| [Extended context](https://platform.claude.com/docs/en/build-with-claude/context-windows#context-window-sizes-by-model) and [interleaved thinking](https://platform.claude.com/docs/en/build-with-claude/extended-thinking#interleaved-thinking) | Beta headers only, no body field | Silently unavailable when the header is stripped; the upstream never sees the capability request | Forward `anthropic-beta` verbatim |
| Beta [tool fields](https://platform.claude.com/docs/en/agents-and-tools/tool-use/overview) | Tool-related beta headers pair with tool schema fields such as `strict` and `defer_loading` | `400` naming the unrecognized tool schema field when the body passes through without its header. For `defer_loading`, see [Retry without tool search](#retry-without-tool-search) | Forward both, or set [`CLAUDE_CODE_DISABLE_EXPERIMENTAL_BETAS=1`](#disable-pre-release-capabilities) |
| [Effort](https://platform.claude.com/docs/en/build-with-claude/effort) and [structured outputs](https://platform.claude.com/docs/en/build-with-claude/structured-outputs) | The `output_config` body field carries effort, structured-output format, and task budget settings; each pairs with its own beta header | `400` naming `output_config`, often `Extra inputs are not permitted`, on Amazon Bedrock and Google Cloud's Agent Platform upstreams | Forward the field and its headers together, or have developers set [`CLAUDE_CODE_DISABLE_EXPERIMENTAL_BETAS=1`](#disable-pre-release-capabilities), which removes the format and task budget settings but not effort. To remove only the format, they can set [`CLAUDE_CODE_DISABLE_STRUCTURED_OUTPUTS=1`](/docs/en/env-vars) instead, which requires v2.1.288 or later |
| Mid-conversation system messages | No beta header. Claude Code sends some reminder and attachment text as `role: "system"` entries in `messages` for Claude Opus 4.8, models released after it, and unrecognized model IDs | `400` such as `Unexpected role "system"` | Claude Code [retries without system messages](#automatic-retry-and-error-forwarding). To stop system messages on an alias of a model released before Claude Opus 4.8, add a [`modelOverrides` entry](#settings-for-unrecognized-model-ids) to the settings you distribute |
| [Effort set per turn](/docs/en/prompt-caching#changing-effort-level) | On models such as Opus 5.5, Sonnet 5.5, Haiku 5.5, Fable 5.2, and Fable 5.1, a beta header pairs with `output_config.effort` on `role: "system"` entries. Each such entry either carries a system message or has empty content | `400` with `messages.N: system content must contain at least one block` when your gateway strips the field from an empty entry | Forward both, or set [`CLAUDE_CODE_DISABLE_EXPERIMENTAL_BETAS=1`](#disable-pre-release-capabilities), for example in the `env` block of [managed settings](/docs/en/managed-settings), to stop the field and the empty entries |
| [Server-side classifier review](/docs/en/permission-modes#server-side-classifier-review) in auto mode | The `anthropic-beta` value that asks for the review, currently `dangerous-tool-use-2026-09-03`, pairs with the `safeguards` body field. The review comes back in the response's `safeguard_results` field | Claude Code can fall back to its own classifier requests when the pair or results are removed, tool-use IDs are rewritten, or a `400` names the value or field. [That fallback ends on February 16, 2027](/docs/en/auto-mode-classifier-billing#when-the-fallback-ends), in Claude Code v2.1.345 or later. From v2.1.319, `ANTHROPIC_BASE_URL` sessions with [feature-flag fetching](/docs/en/env-vars#features-that-need-feature-flag-fetching) turned off by a variable can already have no fallback. Cut-short or unreadable responses end in [denials with no verdict](/docs/en/errors#the-server-returned-no-safety-verdict) | Forward the header and the field unchanged. If your gateway allows `anthropic-beta` values by name, allow that value and still forward the field. Return responses and streaming events unchanged, including `safeguard_results` and tool-use IDs |
| [Prompt caching](/docs/en/prompt-caching) | No beta pairing. Claude Code attaches `cache_control` markers to `system` blocks and to `messages` entries, including `role: "system"` entries appended mid-conversation | No error: the conversation bills as uncached input on every turn, visible as high `input_tokens` with little or no cache activity in `usage` | Forward `cache_control` unchanged wherever it appears, and don't convert block-form `system` or message content to plain strings |
| [Token counting](https://platform.claude.com/docs/en/build-with-claude/token-counting) | No beta pairing; uses the `count_tokens` endpoint | No error: Claude Code falls back to a character-based estimate, so `/context` shows approximate counts. On a Claude apps gateway, Claude Code can [send a billed request to get the count](#optional-endpoints-and-startup-traffic) instead | Expose the endpoint for exact token counts |
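
A stripped `cache_control` marker raises no error, so one way to catch it is to diff a logged request on both sides of the gateway. This is a minimal sketch, assuming you have both bodies as parsed JSON. The function names and sample bodies are hypothetical.

```python
def cache_markers(node, path="$"):
    """Hypothetical helper: map the path of every cache_control key to its value."""
    found = {}
    if isinstance(node, dict):
        for key, value in node.items():
            if key == "cache_control":
                found[f"{path}.{key}"] = value
            else:
                found.update(cache_markers(value, f"{path}.{key}"))
    elif isinstance(node, list):
        for index, item in enumerate(node):
            found.update(cache_markers(item, f"{path}[{index}]"))
    return found


def lost_markers(inbound, outbound):
    """Return the paths of markers the gateway removed, moved, or changed."""
    before, after = cache_markers(inbound), cache_markers(outbound)
    return [path for path, value in before.items() if after.get(path) != value]


# Hypothetical bodies: the gateway flattened block-form `system` to a string.
marker = {"type": "ephemeral"}
messages = [
    {"role": "user", "content": [{"type": "text", "text": "Hi", "cache_control": marker}]}
]
inbound = {
    "system": [{"type": "text", "text": "Be brief.", "cache_control": marker}],
    "messages": messages,
}
outbound = {"system": "Be brief.", "messages": messages}

print(lost_markers(inbound, outbound))  # ['$.system[0].cache_control']
```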

The `ANTHROPIC_DEFAULT_*_MODEL_SUPPORTED_CAPABILITIES` [variables](/docs/en/model-config) declare model capabilities only in the provider configurations: `CLAUDE_CODE_USE_BEDROCK`, `CLAUDE_CODE_USE_VERTEX`, `CLAUDE_CODE_USE_FOUNDRY`, and [`CLAUDE_CODE_USE_MANTLE`](/docs/en/amazon-bedrock#use-the-mantle-endpoint). They have no effect behind an `ANTHROPIC_BASE_URL` gateway.

### Automatic retry and error forwarding

When the upstream rejects one of these capabilities, Claude Code can retry the request on its own with the rejected part removed or changed:

* When a `400` says the `thinking.type` value `enabled` or `adaptive` isn't supported, Claude Code retries once with the other type and keeps the `thinking` field. Later requests to that model keep the switched type until Claude Code exits. Before v2.1.121, Claude Code didn't retry, so [`thinking.type.enabled is not supported`](/docs/en/errors#thinking-type-enabled-is-not-supported-for-this-model) reached the developer
* When the upstream rejects a `role: "system"` entry inside the `messages` array, Claude Code moves the mid-conversation system text into user messages and retries once. After a successful retry, later requests in the conversation keep that text in user messages until the developer runs the `/clear` command or the conversation compacts
* When the upstream rejects only the `cache_control` marker on a mid-conversation system message, Claude Code keeps the system messages and retries once with the marker moved. The marker goes on the last entry in `messages` that isn't a system message, in that retry and in later requests until Claude Code exits
* When the upstream rejects a [thinking signature](https://platform.claude.com/docs/en/build-with-claude/extended-thinking), including with a `400` whose message says the block is `bound to a different conversation`, Claude Code removes earlier thinking blocks from the request, retries, and keeps them out of every later request. New responses still include thinking
* When the gateway or its upstream rejects the [advisor tool](/docs/en/advisor) entry in `tools` as an unrecognized tool type, Claude Code retries once without that entry and its `anthropic-beta` value. [Later requests](#how-long-a-rejected-beta-value-stays-out) omit them. Claude Code recognizes this rejection by a `400` or `422` response whose message names the tool type after `Input tag`, such as `Input tag 'advisor_20260301'`. Before v2.1.280, Claude Code didn't retry this rejection
* When the upstream rejects `output_config.effort` or its `anthropic-beta` value, the gateway sees the request once more without them. [Later requests](#how-long-a-rejected-beta-value-stays-out) omit them. Your gateway needs no change if it forwards the upstream's `400` unmodified and the message:
  * Names `output_config.effort` alongside `Extra inputs are not permitted`
  * Says the model doesn't support the effort parameter
  * Starts with `Unexpected value(s)` and lists `effort-2025-11-24` for the `anthropic-beta` header. Requires v2.1.310 or later. Developers whose [`ANTHROPIC_BETAS`](/docs/en/env-vars) lists the value keep sending it and getting the `400`, so have them remove that entry
* When the upstream rejects the `context_management` field or its `anthropic-beta` value, the gateway sees the request once more without them. [Later requests](#how-long-a-rejected-beta-value-stays-out) omit them. Claude Code recognizes this rejection by its message, for example one containing `context_management: Extra inputs are not permitted`. Before v2.1.304, Claude Code didn't retry this rejection
* When a `400` rejects another `anthropic-beta` value by name, the gateway sees the request once more without it if [the retry covers that value](#retry-without-a-rejected-beta-value)
* When the upstream rejects a beta tool field other than `defer_loading`, such as `strict`, the `400` reaches the developer. Before it does, the gateway can see the request again [without the tool search fields](#retry-without-tool-search). To stop sending such fields, have developers set [`CLAUDE_CODE_DISABLE_EXPERIMENTAL_BETAS=1`](#disable-pre-release-capabilities)

The `bound to a different conversation` rejection comes from the API's [preserved thinking](https://platform.claude.com/docs/en/build-with-claude/preserved-thinking) check, which fails when `system`, `tools`, or earlier `messages` content differs from the request that produced the thinking. A gateway that rewrites any of that content can cause the rejection itself; [Libraries, proxies, and gateways](https://platform.claude.com/docs/en/build-with-claude/preserved-thinking#libraries-proxies-gateways) covers what to pass through unchanged.
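
To see whether your gateway touches that content, you can compare the three fields before and after forwarding. This sketch assumes parsed JSON bodies and treats any reported field as a candidate cause, not proof. It ignores key order and whitespace. The function name and bodies are hypothetical.

```python
# The fields the preserved thinking check covers.
PRESERVED_FIELDS = ("system", "tools", "messages")


def rewritten_fields(inbound, outbound):
    """Hypothetical helper: list the covered fields the gateway changed.

    Compares parsed JSON, so key order is ignored.
    """
    return [f for f in PRESERVED_FIELDS if inbound.get(f) != outbound.get(f)]


# Hypothetical bodies: the gateway prepends its own text to the system prompt.
inbound = {"system": "Be brief.", "messages": [{"role": "user", "content": "Hi"}]}
outbound = {**inbound, "system": "Company policy applies. Be brief."}

print(rewritten_fields(inbound, outbound))  # ['system']
```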

Most of this retry logic matches on the upstream's error wording, so forward error response bodies unmodified. A gateway that wraps upstream errors in its own envelope breaks the recovery path, even when it preserves the status code, unless the envelope's message carries a stable `capability_rejected:` token. [Claude apps gateway substitutes those tokens for cloud providers' error wording](/docs/en/claude-apps-gateway-config#upstream-error-messages), for example `capability_rejected: prompt_too_long`.
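
The two safe options can be sketched as one function: return the upstream bytes untouched, or wrap them and put a token in the message. The function name, the envelope shape, and the `prompt is too long` phrase are assumptions, so check the phrases against your upstream's actual wording.

```python
import json

# Upstream phrase -> token. Assumption: "prompt is too long" matches your upstream.
TOKENS = {
    "bound to a different conversation": "thinking_signature",
    "prompt is too long": "prompt_too_long",
}


def client_error(status, upstream_body, wrap=False):
    """Hypothetical helper: return the (status, body bytes) to send to the client."""
    if not wrap:
        # Preferred path: forward the status and body unmodified.
        return status, upstream_body

    text = upstream_body.decode("utf-8", errors="replace")
    message = "upstream rejected the request"
    for phrase, token in TOKENS.items():
        if phrase in text:
            message = f"capability_rejected: {token}"
            break

    # Assumption: an envelope shaped like the Messages API error object.
    envelope = {
        "type": "error",
        "error": {"type": "invalid_request_error", "message": message},
    }
    return status, json.dumps(envelope).encode("utf-8")
```

The wrapping path only helps with rejections listed in the table of phrases, which is why forwarding unmodified is the safer default.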

#### Retry unchanged, then without earlier thinking

If Claude Code doesn't recognize the error body of your gateway's `400` or `422`, it can retry a request that carried `thinking` or `redacted_thinking` blocks from earlier turns. Claude Code retries once in case the error was transient, and once to test whether your gateway rewrote the upstream's error body for a rejected thinking signature.

Look for the two retries in your gateway's log:

1. The same body again
2. The same body without those blocks, sent only if your gateway answers the first retry with another `400` or `422` that Claude Code doesn't recognize
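
A log script can label these retries by comparing each later body with the rejected one. This is a minimal sketch, assuming parsed JSON bodies and that nothing except the thinking blocks changes on the second retry. The function names and labels are hypothetical.

```python
THINKING_TYPES = {"thinking", "redacted_thinking"}


def without_thinking(body):
    """Hypothetical helper: copy a body with its thinking blocks removed."""
    messages = []
    for message in body["messages"]:
        content = message["content"]
        if isinstance(content, list):  # String content has no blocks to remove.
            content = [b for b in content if b.get("type") not in THINKING_TYPES]
        messages.append({**message, "content": content})
    return {**body, "messages": messages}


def classify_retry(rejected, later):
    """Label a later request relative to the rejected one."""
    if later == rejected:
        return "unchanged"
    # Assumption: the second retry differs only by the removed blocks.
    if later == without_thinking(rejected):
        return "without thinking"
    return "other"
```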

The following table shows what Claude Code does after your gateway accepts or rejects the retries, and what you do:

| Your gateway | What follows | What you do |
| :- | :- | :- |
| Accepts the first retry | Later requests still carry those blocks | Nothing |
| Rejects the first retry, then accepts the second | Later requests omit those blocks too | Nothing, unless your gateway rewrites the upstream's error bodies. Then forward them unmodified, or put `capability_rejected: thinking_signature` in the rewritten message when the upstream rejects a thinking signature. Claude Code then recognizes the rejection and sends [a single retry without the blocks](#automatic-retry-and-error-forwarding). |
| Rejects both retries | Another retry of the same request can follow, such as the [retry without tool search](#retry-without-tool-search). If none does, the developer sees the original error, followed by `If other sessions work and this one keeps failing, start a new session`. Later requests carry those blocks again. | If your gateway rewrites the upstream's error bodies, forward them unmodified, so that Claude Code can recognize the error. Otherwise, nothing. |

To disable both retries, for example because your gateway rejects requests itself under a content policy, have developers set [`CLAUDE_CODE_DISABLE_REPLAYED_THINKING_PROBE`](/docs/en/env-vars) to `1`, which requires Claude Code v2.1.334 or later. With the retries disabled, a conversation that the second retry would have recovered keeps failing until the developer starts a new session.

#### Retry without a rejected beta value

When a `400` rejects by name an `anthropic-beta` value that this retry covers, the gateway sees the request once more without it. [Later requests](#how-long-a-rejected-beta-value-stays-out) omit the value. Most values it covers require v2.1.314 or later.

Your gateway needs no change if the message of the `400` it returns carries the value in either of these forms:

* **The API's sentence**: the `Unexpected value(s)` sentence that lists the value for the `anthropic-beta` header
* **A `beta_header:` token**: the [`capability_rejected:` token](#automatic-retry-and-error-forwarding) `capability_rejected: beta_header:` followed by the value

The retry doesn't cover cases such as a value with its own retry, a value Claude Code doesn't recognize, or a message that names no value:

* **A value with its own retry, such as advisor or tool search**: the gateway sees [that capability's own retry](#automatic-retry-and-error-forwarding) instead
* **A value Claude Code doesn't recognize**: a value that a developer set through `ANTHROPIC_BETAS` stays on each request, so the developer's requests keep failing with the `400`. Have the developer remove the entry
* **A bare `invalid beta flag`**: Claude Code guesses which value the upstream rejected. If the request carried a value it guesses at, the gateway sees the request again without that value. If the `400` still reaches the developer, have your gateway name the rejected value in one of those forms

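#### How long a rejected beta value stays out

Which requests omit a rejected value, and for how long, depends on what the upstream rejected and how the error message named it: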

| Upstream rejected | Requests that omit it | Until |
| :- | :- | :- |
| The advisor tool type, or the advisor's `anthropic-beta` value | Requests to the same base URL. `/advisor` is unavailable | Claude Code exits |
| `output_config.effort` or its `anthropic-beta` value | Requests for the same model | Claude Code exits |
| `context_management` or another `anthropic-beta` value the [retry by name](#retry-without-a-rejected-beta-value) covers | Requests in the same conversation | The conversation ends or Claude Code rebuilds its prompt, such as when the main conversation compacts |
| `context_management` or another value the retry by name covers, when the error message opens with the API's own sentence for the rejection, such as `Unexpected value(s)`, or carries a `beta_header:` token | Requests in the same conversation, plus new conversations on the model the rejected request named, including after `/clear` | Claude Code exits |

#### Retry without tool search

On v2.1.305 or later, Claude Code resends a request without [`defer_loading` fields and `tool_reference` blocks](/docs/en/mcp#tool-search-through-a-gateway) after a `400` or `422` that names tool search or whose cause it doesn't recognize. After a successful retry, later requests in that conversation omit them too.

The developer's requests keep working without any change on the gateway, with their MCP tools loaded upfront. When Claude Code tries tool search again, the gateway can see another rejected request followed by its retry. For tool search itself, Claude Code expects the gateway to forward the `defer_loading` fields and `tool_reference` blocks with their `anthropic-beta` value.
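
To spot this retry in your logs, or to confirm that your gateway forwards the fields, you can scan each body for them. This sketch assumes a `tool_reference` block is a JSON object whose `type` is `tool_reference`. The function names and sample bodies are hypothetical.

```python
def uses_tool_search(node):
    """Hypothetical helper: True if a body has defer_loading or tool_reference."""
    if isinstance(node, dict):
        # Assumption: tool_reference blocks are identified by their `type`.
        if "defer_loading" in node or node.get("type") == "tool_reference":
            return True
        return any(uses_tool_search(value) for value in node.values())
    if isinstance(node, list):
        return any(uses_tool_search(item) for item in node)
    return False


def dropped_tool_search(rejected, later):
    """True when the rejected request used tool search and the later one doesn't."""
    return uses_tool_search(rejected) and not uses_tool_search(later)


# Hypothetical bodies, reduced to the relevant fields.
rejected = {"tools": [{"name": "lookup", "defer_loading": True}]}
later = {"tools": [{"name": "lookup"}]}
print(dropped_tool_search(rejected, later))  # True
```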

### `fallback_check` in `metadata.user_id`

When [auto mode's server-side checks](/docs/en/permission-modes#server-side-classifier-review) don't reach a session, Claude Code adds `"fallback_check":1` to the JSON string in `metadata.user_id` on some of its own classifier requests. Don't reject a request that has the key: after some rejections, Claude Code denies the action the request was checking.

Where [the API has stopped accepting these requests from an organization](/docs/en/auto-mode-classifier-billing#stop-approval-prompts-behind-a-gateway), it returns a `400` whose `error.details.error_code` is `auto_mode_gateway_check_retired`. If your gateway rewrites errors, keep the `400` status and keep `auto_mode_gateway_check_retired` in `error.details.error_code` or the error message.
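
A gateway that rewrites errors might carry the code across like this. It's a minimal sketch that assumes a parsed upstream error body. The function name and the generic message are hypothetical.

```python
RETIRED = "auto_mode_gateway_check_retired"


def rewrite_error(status, upstream):
    """Hypothetical rewrite: hide upstream wording but keep the status and this code."""
    error = upstream.get("error") or {}
    code = (error.get("details") or {}).get("error_code")

    # Assumption: the gateway's own envelope has an `error` object.
    rewritten = {"error": {"message": "upstream request failed"}}
    if code == RETIRED:
        rewritten["error"]["details"] = {"error_code": RETIRED}
    return status, rewritten
```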

### `cc_entrypoint` in `metadata.user_id`

Claude Code can add a `cc_entrypoint` key to the JSON string in `metadata.user_id` on requests through a gateway. Its value is the client name from the [system prompt attribution block](#system-prompt-attribution-block), such as `cli` or `sdk-ts`. Requests succeed without the key. To pass the name on to the upstream, forward `metadata.user_id` unchanged. Requires Claude Code v2.1.346 or later.

When Claude Code runs with `CLAUDE_CODE_ATTRIBUTION_HEADER=0`, it omits the key along with the attribution block.
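
Because `metadata.user_id` holds JSON inside a string, a gateway that logs these keys needs a second parse. This sketch reads the keys without modifying the body and tolerates a missing or non-JSON value. The function name is hypothetical, and the sample string shows only the two keys covered here.

```python
import json


def user_id_keys(body):
    """Hypothetical helper: parse metadata.user_id for logging, leaving body as is."""
    raw = (body.get("metadata") or {}).get("user_id")
    if not isinstance(raw, str):
        return {}
    try:
        parsed = json.loads(raw)
    except json.JSONDecodeError:
        return {}  # Nothing to log. Still forward the request.
    return parsed if isinstance(parsed, dict) else {}


# Hypothetical value: a real string can hold other keys.
body = {"metadata": {"user_id": '{"fallback_check":1,"cc_entrypoint":"cli"}'}}
print(user_id_keys(body).get("cc_entrypoint"))  # cli
```

Forward the original string rather than re-serializing the parsed copy, so the value reaches the upstream unchanged.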

### Disable pre-release capabilities

When your gateway or its upstream rejects pre-release `anthropic-beta` values or the body fields that pair with them, and you can't forward both halves, have developers set `CLAUDE_CODE_DISABLE_EXPERIMENTAL_BETAS=1`. With the variable set, Claude Code stops sending pre-release capabilities and the `anthropic-beta` values that pair with them, including:

* Context management and its `context_management` body field
* The beta tool schema fields, such as `strict` and `defer_loading`. The standard `name`, `description`, `input_schema`, and `cache_control` tool fields stay
* The structured-output `output_config.format` field. Requires Claude Code v2.1.287 or later
* The `output_config.task_budget` field
* [MCP tool search](/docs/en/mcp#scale-with-mcp-tool-search), so every MCP tool loads upfront, except where [tool search stays on](/docs/en/mcp#configure-tool-search)

The variable doesn't strip every `anthropic-beta` value. What it leaves in place includes:

* The `anthropic-beta` values for extended context, interleaved thinking, and effort, which cloud providers also accept
* The top-level `output_config.effort` field. [Automatic retry and error forwarding](#automatic-retry-and-error-forwarding) covers an upstream that rejects it
* The adaptive reasoning `thinking` field, which has no beta header
* The `role: "system"` entries that carry [mid-conversation system messages](#feature-pass-through)
* The `anthropic-beta` value and `safeguards` field for auto mode's [server-side classifier review](/docs/en/permission-modes#server-side-classifier-review), in sessions where that review stays on, such as when `/status` shows **Auto mode server** as `Enabled`
* The OAuth `anthropic-beta` value that subscription authentication requires
* Header values and body fields developers add themselves through [`ANTHROPIC_BETAS`](/docs/en/env-vars) or [`CLAUDE_CODE_EXTRA_BODY`](/docs/en/env-vars)
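
To confirm the variable took effect, you can scan a logged body for the fields it removes. This sketch covers only the fields named in this section, which may not be the full set. The function name and sample body are hypothetical.

```python
def prerelease_fields(body):
    """Hypothetical helper: list fields the variable is expected to remove.

    Assumption: only the fields named in this section are checked.
    """
    found = []
    if "context_management" in body:
        found.append("context_management")

    output_config = body.get("output_config") or {}
    for key in ("format", "task_budget"):  # `effort` stays, so it isn't flagged.
        if key in output_config:
            found.append(f"output_config.{key}")

    for index, tool in enumerate(body.get("tools") or []):
        for key in ("strict", "defer_loading"):
            if key in tool:
                found.append(f"tools[{index}].{key}")
    return found


# Hypothetical body, reduced to the relevant fields.
body = {"output_config": {"effort": "high"}, "tools": [{"name": "a", "strict": True}]}
print(prerelease_fields(body))  # ['tools[0].strict']
```

A field can still appear with the variable set, for example when a developer adds it through `CLAUDE_CODE_EXTRA_BODY` or when tool search stays on.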

When a host platform that embeds Claude Code sets [`CLAUDE_CODE_PROVIDER_MANAGED_BY_HOST`](/docs/en/env-vars), `CLAUDE_CODE_DISABLE_EXPERIMENTAL_BETAS` doesn't stop auto mode sessions on Amazon Bedrock, Google Cloud's Agent Platform, Microsoft Foundry, or a [Claude apps gateway](/docs/en/claude-apps-gateway) from asking the server for [classifier review](/docs/en/permission-modes#server-side-classifier-review). That review adds an `anthropic-beta` value and a `safeguards` request field.

On Claude Code v2.1.227 or later, your organization can keep [MCP tool search](/docs/en/mcp#scale-with-mcp-tool-search) on under this variable through [managed settings](/docs/en/managed-settings). What Claude Code sends with that override in place depends on how you connect:

* On a direct connection without the HIPAA configuration, or through a gateway set with `ANTHROPIC_BASE_URL`, Claude Code keeps sending the tool-search beta header, `defer_loading` tool fields, and `tool_reference` blocks
* On a cloud provider, or signed in through a [Claude apps gateway](/docs/en/claude-apps-gateway), the override has no effect
* In a session that [gets the HIPAA configuration](/docs/en/hipaa-setup#check-how-developers-sign-in-and-connect), the override has no effect and tool search stays off

## Debug auto mode checks

If developers behind your gateway see messages such as [`this session isn't eligible`](/docs/en/auto-mode-classifier-billing) or [`Auto mode can't check actions in this session`](/docs/en/auto-mode-classifier-billing#stop-approval-prompts-behind-a-gateway), check whether auto mode's [server-side checks](/docs/en/permission-modes#server-side-classifier-review) reach them. To test Claude Desktop on a third-party provider, follow [Test Auto mode checks on one device](https://claude.com/docs/third-party/claude-desktop/gateway#test-auto-mode-checks-on-one-device).

To test a session, use Claude Code v2.1.345 or later in an affected developer's usual shell. Earlier versions can miss a gateway that changes tool-use IDs.

1. Run `claude --permission-mode auto` through the gateway.
2. Read the **Auto mode server** row in `/status` before the first prompt.
3. Ask Claude to run a shell command, and read the row again after the reply.

The row's value before the first prompt and after the reply tells you what to check next:

* **`Enabled` both times, and the command ran**: your gateway is returning [`safeguard_results`](#beta-header-and-body-field-pairs). To check tool-use IDs too, [compare a logged request](#compare-a-logged-auto-mode-request). This test covers streamed responses only, so check your gateway's handling of non-streaming responses for the same fields.
* **`Enabled` both times, but the session shows `auto mode's check had no usable answer` or [`gave no verdict`](/docs/en/errors#the-server-returned-no-safety-verdict)**: check for timeouts or buffering that cut responses short. Then check anything that rewrites the response body. For causes outside the gateway, such as a hook, see the linked entry.
* **`not offered here` in the value**: the checks aren't available to this session, so contact support.
* **`not offered for this model` in the value**: the session runs on an older Amazon Bedrock model, so switch to a model or inference profile that [auto mode supports](/docs/en/permission-modes#eliminate-prompts-with-auto-mode).
* **`Disabled` as soon as the session starts**: Claude Code sends requests without the checks. For the session you're testing, remove [`CLAUDE_CODE_AUTO_MODE_SERVER=0`](/docs/en/env-vars) from settings files and the shell. If your gateway accepts beta features, remove [`CLAUDE_CODE_DISABLE_EXPERIMENTAL_BETAS=1`](#disable-pre-release-capabilities) too.

  If your `ANTHROPIC_BASE_URL` gateway needs `CLAUDE_CODE_DISABLE_EXPERIMENTAL_BETAS=1`, keep it and set `CLAUDE_CODE_AUTO_MODE_SERVER=1` in the shell or user settings. If managed settings set `CLAUDE_CODE_DISABLE_EXPERIMENTAL_BETAS`, set `CLAUDE_CODE_AUTO_MODE_SERVER=1` there too.
* **A change to `Disabled` or `Not reaching this session` after Claude replies**: [compare a logged request](#compare-a-logged-auto-mode-request). If you see a **Proxy** row in `/status` and [that proxy](/docs/en/network-config#proxy-configuration) inspects HTTPS traffic, it can drop fields the checks need. Ask its owner to make the same comparison on both sides of the proxy.

After each change, restart Claude Code and check again.

Fix what you find before [February 16, 2027, when Claude Code's own classifier requests end](/docs/en/auto-mode-classifier-billing#when-the-fallback-ends).

### Compare a logged auto mode request

To find which header value or field your gateway removes or changes, use its logs from the [session you tested](#debug-auto-mode-checks). Find the first request that reached the gateway with a `safeguards` field, because a session can stop sending that field after a failure.

Compare that request and its response on both sides of the gateway, and [pass through](#beta-header-and-body-field-pairs) any of these that are missing or have a different value:

* The `safeguards` field and the `dangerous-tool-use-2026-09-03` beta value in the request
* `delta.safeguard_results` in a streaming response's final `message_delta` event
* `safeguard_results` at the top level of a non-streaming response
* The `tool_use` IDs in the response. Check these first if developers see `Auto mode couldn't check this action`.
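
For a streamed response in the Anthropic Messages format, the comparison can be sketched as follows. It assumes lowercase header names, raw server-sent event text with one JSON object per `data:` line, and tool-use IDs in `content_block_start` events. The function names and sample values are hypothetical, and `safeguards` and `safeguard_results` are compared as opaque values.

```python
import json

BETA = "dangerous-tool-use-2026-09-03"


def summarize(headers, body, sse_text):
    """Hypothetical helper: collect the values to compare on one side."""
    betas = [v.strip() for v in headers.get("anthropic-beta", "").split(",")]
    results, tool_ids = None, []
    for line in sse_text.splitlines():
        if not line.startswith("data:"):
            continue
        event = json.loads(line[len("data:"):])  # Assumption: one object per line.
        if event.get("type") == "message_delta":
            # The last message_delta event overwrites earlier ones.
            results = event.get("delta", {}).get("safeguard_results")
        elif event.get("type") == "content_block_start":
            block = event.get("content_block", {})
            if block.get("type") == "tool_use":
                tool_ids.append(block.get("id"))
    return {
        "beta": BETA in betas,
        "safeguards": body.get("safeguards"),
        "safeguard_results": results,
        "tool_use_ids": tool_ids,
    }


def differences(client_side, upstream_side):
    """List the values that differ between the two sides of the gateway."""
    return [key for key in client_side if client_side[key] != upstream_side[key]]


def sample_stream(tool_id):
    """Build a hypothetical two-event stream with placeholder results."""
    events = [
        {"type": "content_block_start", "content_block": {"type": "tool_use", "id": tool_id}},
        {"type": "message_delta", "delta": {"safeguard_results": "placeholder"}},
    ]
    return "\n\n".join(f"data: {json.dumps(event)}" for event in events)


headers, body = {"anthropic-beta": BETA}, {"safeguards": "placeholder"}
client_side = summarize(headers, body, sample_stream("id-rewritten"))
upstream_side = summarize(headers, body, sample_stream("id-original"))
print(differences(client_side, upstream_side))  # ['tool_use_ids']
```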

If the upstream's response has no `safeguard_results` field, check that the route ends at a Claude model in a [format the upstream accepts](#format-mismatch-with-the-upstream). The checks also might not [have reached that platform yet](/docs/en/auto-mode-classifier-billing#why-the-notice-appears).

If developers see `Request too large` or another size error, check your request size limits, because requests with `safeguards` can be up to about 1 MB larger.

### Update Claude Code for custom model names

If a gateway or Microsoft Foundry model name contains the ID of a model older than the one it serves, use Claude Code v2.1.348 or later to keep the checks working. With such a name, checks on versions before v2.1.347 can fail for tool calls that a [hook](/docs/en/hooks) changed and for work that a [subagent](/docs/en/sub-agents) returns. Skip v2.1.347, which can fail behind some gateways.

## Model discovery

When `ANTHROPIC_BASE_URL` points at a gateway that exposes the Anthropic Messages format, Claude Code can query the gateway's `/v1/models` endpoint at startup and add the returned models to the `/model` picker. If you or your administrator set `replaceBuiltInOptions` in a [`modelPicker`](/docs/en/settings-reference#modelpicker) lineup, Claude Code hides the discovered models from the picker.

To enable discovery, set [`CLAUDE_CODE_ENABLE_GATEWAY_MODEL_DISCOVERY=1`](/docs/en/env-vars) in a developer's own environment or through managed settings. Discovery is off by default so that gateways backed by a shared API key don't surface every model the key can access to every user.

### When discovery runs

Discovery applies only to the Anthropic Messages format. It doesn't run when:

* Any `CLAUDE_CODE_USE_*` provider variable is set, even if `ANTHROPIC_BASE_URL` is also set
* `ANTHROPIC_BASE_URL` is unset or points at `api.anthropic.com`

Discovery still runs when [nonessential traffic is turned off](/docs/en/llm-gateway-connect#turn-off-traffic-outside-the-gateway-path), because the request goes only to your gateway.
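
These conditions can be written as a check against a developer's environment. This is a sketch of the rules as documented, not Claude Code's own code. It checks the `CLAUDE_CODE_USE_*` provider variables listed in the code, treats an empty value as unset, and doesn't check credentials. The function name and URL are hypothetical.

```python
from urllib.parse import urlsplit

# CLAUDE_CODE_USE_* provider variables.
PROVIDER_VARS = (
    "CLAUDE_CODE_USE_BEDROCK",
    "CLAUDE_CODE_USE_VERTEX",
    "CLAUDE_CODE_USE_FOUNDRY",
    "CLAUDE_CODE_USE_MANTLE",
    "CLAUDE_CODE_USE_ANTHROPIC_AWS",
)


def discovery_can_run(env):
    """Hypothetical helper: apply the documented conditions to an environment."""
    if env.get("CLAUDE_CODE_ENABLE_GATEWAY_MODEL_DISCOVERY") != "1":
        return False  # Discovery is off by default.
    if any(env.get(name) for name in PROVIDER_VARS):
        return False  # A provider variable wins over ANTHROPIC_BASE_URL.
    base_url = env.get("ANTHROPIC_BASE_URL")
    if not base_url:
        return False
    return urlsplit(base_url).hostname != "api.anthropic.com"


env = {
    "CLAUDE_CODE_ENABLE_GATEWAY_MODEL_DISCOVERY": "1",
    "ANTHROPIC_BASE_URL": "https://gateway.example.com",  # Hypothetical URL.
}
print(discovery_can_run(env))  # True
```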

### Request and response

The request is `GET /v1/models?limit=1000`, with a default timeout of 3 seconds. Claude Code treats any redirect as a failure so the credential can't leak to a redirect target. Discovery fails silently if the gateway responds slower than the timeout or redirects `/v1/models`, even from `http` to `https`, so serve the endpoint directly at the configured base URL.

To give a slow gateway longer, set [`CLAUDE_CODE_GATEWAY_MODEL_DISCOVERY_TIMEOUT_MS`](/docs/en/env-vars#variables). The variable requires Claude Code v2.1.269 or later.
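
Because discovery fails silently, a direct probe can show whether a redirect or a slow response is the cause. This sketch uses `http.client`, which doesn't follow redirects. It sends only the bearer header and also reports any status other than `200`. The function names are hypothetical.

```python
import http.client
import time
from urllib.parse import urlsplit


def discovery_problem(status, elapsed, timeout=3.0):
    """Hypothetical helper: describe a problem with the response, or return None."""
    if 300 <= status < 400:
        return f"redirect ({status})"
    if elapsed > timeout:
        return f"slower than {timeout} s"
    if status != 200:  # Report any other status for you to check.
        return f"status {status}"
    return None


def probe(base_url, token, timeout=3.0):
    """Send the discovery request once and report any problem."""
    url = urlsplit(base_url)
    if url.scheme == "https":
        conn = http.client.HTTPSConnection(url.netloc, timeout=timeout)
    else:
        conn = http.client.HTTPConnection(url.netloc, timeout=timeout)
    path = url.path.rstrip("/") + "/v1/models?limit=1000"
    start = time.monotonic()
    try:
        conn.request("GET", path, headers={"Authorization": f"Bearer {token}"})
        response = conn.getresponse()
        response.read()  # Include the body in the measured time.
    except OSError as exc:  # Covers socket timeouts and refused connections.
        return f"connection failed: {exc}"
    finally:
        conn.close()
    return discovery_problem(response.status, time.monotonic() - start, timeout)
```

Call `probe` with the exact `ANTHROPIC_BASE_URL` value that developers use, since a different scheme or path can hide a redirect.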

Claude Code sends the discovery request with both credential headers below and omits a header whose value doesn't resolve. Sending both headers requires Claude Code v2.1.248 or later. Earlier versions send only `Authorization` when `ANTHROPIC_AUTH_TOKEN` is set and only `x-api-key` otherwise.

* `Authorization`: `ANTHROPIC_AUTH_TOKEN` as a bearer token, otherwise the [`apiKeyHelper`](/docs/en/llm-gateway-connect#rotate-credentials-with-apikeyhelper) value as a bearer token. With [company sign-in](/docs/en/llm-gateway-rollout#set-up-sign-in-with-company-accounts), this header carries the sign-in's token instead.
* `x-api-key`: the API key Claude Code resolved, such as `ANTHROPIC_API_KEY`. When a helper value is the only credential, this header carries it too, so the value arrives in both headers. With company sign-in, Claude Code omits this header.

Claude Code also sends any headers from `ANTHROPIC_CUSTOM_HEADERS`. When a custom header has a non-empty value, Claude Code sends it in place of a built-in header of the same name, matching names case-insensitively. With company sign-in, it drops a custom `Authorization` or `x-api-key` header.

When neither credential header's value resolves, Claude Code skips discovery and writes a `[gatewayDiscovery] skipped` line to the debug log of a `claude --debug` session. If you supply a credential only through `ANTHROPIC_CUSTOM_HEADERS`, Claude Code still skips discovery.
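
The header rules for v2.1.248 or later can be summarized as a function that predicts what your gateway receives. This is a sketch of the documented behavior, not Claude Code's own code. The function and parameter names are hypothetical.

```python
def discovery_headers(auth_token=None, helper=None, api_key=None,
                      sign_in=None, custom=None):
    """Hypothetical helper: return lowercase headers, or None if discovery is skipped."""
    if sign_in:
        bearer, key = sign_in, None  # Company sign-in omits x-api-key.
    else:
        bearer = auth_token or helper
        # A helper value that is the only credential fills x-api-key too.
        key = api_key or (None if auth_token else helper)

    if not bearer and not key:
        return None  # Custom headers alone don't count as a credential.

    headers = {}
    if bearer:
        headers["authorization"] = f"Bearer {bearer}"
    if key:
        headers["x-api-key"] = key

    for name, value in (custom or {}).items():
        name = name.lower()  # Names match case-insensitively.
        if not value and name in headers:
            continue  # Only a non-empty value replaces a built-in header.
        if sign_in and name in ("authorization", "x-api-key"):
            continue
        headers[name] = value
    return headers


print(discovery_headers(helper="h"))  # {'authorization': 'Bearer h', 'x-api-key': 'h'}
```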

Claude Code reads `id`, the optional `display_name`, and the optional `description` from each entry in the response's `data` array:

```json theme={null}
{
  "data": [
    {
      "id": "claude-sonnet-4-6",
      "display_name": "Claude Sonnet 4.6",
      "description": "Default model for everyday coding tasks"
    },
    { "id": "claude-opus-4-8" }
  ]
}
```

Claude Code keeps an entry when its `id` contains `claude` or `anthropic` anywhere in the string, matched case-insensitively, and ignores the rest. Provider-prefixed IDs such as `vertex_ai/claude-sonnet-4-6` or `bedrock/anthropic.claude-sonnet-4-5` pass the filter; an ID that contains neither substring doesn't. Before v2.1.223, Claude Code kept an entry only when its `id` began with `claude` or `anthropic`, which hid provider-prefixed IDs.
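
You can apply the same rule to your gateway's response to see which entries the filter ignores. This is a minimal sketch of the v2.1.223 or later behavior. The function name and the `team-default` alias are hypothetical.

```python
def ignored_ids(response):
    """Hypothetical helper: list IDs containing neither `claude` nor `anthropic`."""
    return [
        entry["id"]
        for entry in response["data"]
        if not any(word in entry["id"].lower() for word in ("claude", "anthropic"))
    ]


response = {
    "data": [
        {"id": "vertex_ai/claude-sonnet-4-6"},
        {"id": "bedrock/anthropic.claude-sonnet-4-5"},
        {"id": "team-default"},  # Hypothetical alias with neither substring.
    ]
}
print(ignored_ids(response))  # ['team-default']
```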

### Picker entries and caching

The picker is the interactive model list that opens when a developer runs `/model` in Claude Code. Each discovered entry uses `display_name` as its name when the gateway sends one that differs from the `id`. Otherwise the entry shows the model's name when Claude Code [recognizes the `id`](/docs/en/model-config#customize-pinned-model-display-and-capabilities), and the `id` when it doesn't. For example, an entry with the `id` `my-gateway-claude-sonnet-4-6` and no `display_name` appears as `Sonnet 4.6`.

Discovery adds only models that the [`availableModels` managed setting](/docs/en/settings-reference#availablemodels) allows.

Each entry also shows the model's `description`, collapsed to one line. An entry without a `description` reads "From gateway" instead. Before v2.1.257, every discovered entry read "From gateway".
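
The naming and description rules can be sketched as a preview of a picker row. The function name and the one-entry lookup table are hypothetical.

```python
# Hypothetical stand-in for the IDs Claude Code recognizes.
KNOWN_MODELS = {"my-gateway-claude-sonnet-4-6": "Sonnet 4.6"}


def picker_row(entry):
    """Hypothetical helper: return the (name, description) for a discovered entry."""
    model_id = entry["id"]
    display_name = entry.get("display_name")
    if display_name and display_name != model_id:
        name = display_name
    else:
        # A recognized ID shows the model's name, any other ID shows as is.
        name = KNOWN_MODELS.get(model_id, model_id)
    # Collapse whitespace to one line, with the default text as the fallback.
    description = " ".join((entry.get("description") or "").split())
    return name, description or "From gateway"


print(picker_row({"id": "my-gateway-claude-sonnet-4-6"}))
# ('Sonnet 4.6', 'From gateway')
```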

A discovered ID doesn't get its own row when it matches a row already in the picker:

* Same ID: the discovered ID exactly matches an existing row's ID, or the two IDs are spellings of the same [Fable](/docs/en/model-config#work-with-fable) version.
* Same model as a built-in alias: when a discovered explicit ID names the model that a built-in alias currently resolves to, the picker shows only the alias row. For example, while `sonnet` resolves to `claude-sonnet-5-5`, a discovered `claude-sonnet-5-5` collapses into the `sonnet` row, and a discovered `claude-sonnet-5` still gets its own row.

Results are cached to `~/.claude/cache/gateway-models.json`, or `%USERPROFILE%\.claude\cache\gateway-models.json` on Windows, and refreshed on each startup. If you set [`CLAUDE_CONFIG_DIR`](/docs/en/env-vars), the cache lives under that directory instead. If the request fails or the gateway doesn't implement `/v1/models`, the picker falls back to the cached list from the previous startup or to the built-in model list.

If your gateway serves Claude models under aliases that don't match the discovery filter, developers can add those aliases manually with the [model configuration](/docs/en/model-config) variables.

## Related resources

For the rest of the gateway documentation set and the underlying API references:

* [Gateway overview](/docs/en/gateways): what a gateway is and how to choose between Claude apps gateway and another product
* [Other LLM gateways](/docs/en/llm-gateway): how to roll out a gateway your organization runs and how it interacts with claude.ai subscriptions
* [Roll out an LLM gateway for your organization](/docs/en/llm-gateway-rollout): the admin checklist that uses this guide
* [Connect Claude Code to an LLM gateway](/docs/en/llm-gateway-connect): per-developer configuration and the troubleshooting table
* [Beta headers reference](https://platform.claude.com/docs/en/api/beta-headers): how to send the `anthropic-beta` header
* [Messages API](https://platform.claude.com/docs/en/api/messages): the API format an Anthropic-format gateway implements