# Roll out an LLM gateway for your organization
Source: https://code.claude.com/docs/en/llm-gateway-rollout

Deploy a gateway product for Claude Code: configure it to forward what Claude Code sends, issue developer credentials, distribute the configuration through managed settings, and verify the rollout.

This page walks an administrator through rolling out an LLM gateway for Claude Code. It assumes you have deployed a gateway product that meets the [gateway requirements](#gateway-requirements). It doesn't cover deploying or operating any specific product; for that, follow the vendor's documentation.

> [!NOTE]
>
> * To connect Claude Code on your own machine to an existing gateway, see [Connect Claude Code to an LLM gateway](/docs/en/llm-gateway-connect)
> * For what Claude Code sends to a gateway and what to forward, see the [gateway compatibility guide](/docs/en/llm-gateway-protocol)

## Prerequisites

To complete the rollout, you'll need:

* A gateway deployed on your infrastructure, serving HTTPS at the exact address you'll distribute to developers, not an address that redirects to it, and configured to route Claude model names to your provider
* A provider credential for the gateway to forward with:
  * For the Anthropic API: an API key from the [Claude Console](https://platform.claude.com/settings/keys)
  * For a cloud provider: cloud credentials with model access. See the prerequisites on the [Amazon Bedrock](/docs/en/amazon-bedrock#prerequisites), [Google Cloud's Agent Platform](/docs/en/google-vertex-ai#prerequisites), or [Microsoft Foundry](/docs/en/microsoft-foundry#prerequisites) page
* A way to deliver settings files to developer machines, such as MDM or configuration management
  * If you don't have one yet, [how settings reach devices](/docs/en/admin-setup#decide-how-settings-reach-devices) compares the options

### Gateway requirements

Whichever product provides the gateway, it must:

* **Accept a supported API format**: one of the formats in the [API formats table](/docs/en/llm-gateway-protocol#api-formats). The rollout steps below assume the Anthropic Messages API at `POST /v1/messages`, which most gateways serve
* **Stream responses**: pass server-sent events through as they arrive, including keep-alive pings, instead of buffering the whole response; [streaming](/docs/en/llm-gateway-protocol#streaming) covers what buffering or stripped pings break
* **Route Claude model names**: map each name developers use to an upstream model. Claude Code sends a model name such as `claude-sonnet-4-6` in each request; in most gateway products the mapping is a model list or routing table in the gateway's own configuration
* **Forward headers and body unchanged**: pass `anthropic-beta`, `anthropic-version`, and the request body through in both directions; the [feature pass-through table](/docs/en/llm-gateway-protocol#feature-pass-through) maps each to the feature that breaks without it
* **Return upstream errors unmodified**: Claude Code's automatic recovery matches on error wording, so wrapping errors in the gateway's own envelope breaks it. The exception is an envelope whose message carries one of the `capability_rejected:` tokens that a [Claude apps gateway substitutes for cloud providers' error wording](/docs/en/claude-apps-gateway-config#upstream-error-messages)
* **Exempt the path from request-body WAF inspection**: Claude Code prompts carry source code and XML-style tags that match cross-site-scripting body rules; a WAF in front of the gateway returns `403` on real sessions while short test requests pass
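
Because short test requests pass a WAF that real sessions trip, it helps to probe with markup on purpose. This is a minimal sketch, assuming a bearer-token gateway; the `waf_probe` name and the `<script>` payload are illustrative, and a pass doesn't prove that every rule is exempted.

```bash
# waf_probe is a hypothetical helper, not part of Claude Code.
# Usage: waf_probe <base-url> <key> <model>
waf_probe() {
  # Assumption: a script tag is enough to match a cross-site-scripting body rule.
  body=$(printf '{"model": "%s", "max_tokens": 1, "messages": [{"role": "user", "content": "<script>alert(1)</script>"}]}' "$3")
  # Discard the response body and keep only the HTTP status code.
  code=$(curl -sS -o /dev/null -w '%{http_code}' -X POST "$1/v1/messages" \
    -H "Authorization: Bearer $2" \
    -H "anthropic-version: 2023-06-01" \
    -H "content-type: application/json" \
    -d "$body")
  case "$code" in
    200) echo "passed" ;;
    403) echo "blocked: check WAF body rules" ;;
    *)   echo "inconclusive: HTTP $code" ;;
  esac
}
```

A `403` can have other causes, so compare the result with a plain request that uses the same key and model.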

Optionally, serve `GET /v1/models` so Claude Code can populate the model picker from your gateway with [model discovery](/docs/en/llm-gateway-protocol#model-discovery).
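
To preview what discovery might add to the picker, list the endpoint's model IDs and keep those containing `claude` or `anthropic`, the filter described in [What to distribute](#what-to-distribute). This is a rough sketch, assuming a bearer-token gateway whose response carries each name in an `"id"` field; `list_claude_models` is a hypothetical helper name.

```bash
# list_claude_models is a hypothetical helper, not part of Claude Code.
# Usage: list_claude_models <base-url> <key>
list_claude_models() {
  # Assumption: each model appears as "id": "<name>" in the JSON response.
  # grep extracts the pairs, cut keeps the value, and the last grep filters names.
  curl -sS "$1/v1/models" \
    -H "Authorization: Bearer $2" \
    -H "anthropic-version: 2023-06-01" |
    grep -o '"id" *: *"[^"]*"' |
    cut -d '"' -f 4 |
    grep -E 'claude|anthropic'
}
```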

## Rollout steps

The rollout takes five steps, each with a checkpoint:

1. [Confirm the gateway routes your models](#confirm-the-gateway-routes-your-models)
2. [Issue each developer a credential](#issue-developer-credentials)
3. [Test Claude Code against the gateway](#test-claude-code-against-the-gateway)
4. [Distribute the base URL and credentials](#distribute-the-configuration)
5. [Verify from a developer machine](#verify-the-rollout)

The steps involve three different credentials, and the checkpoints name them by placeholder so you can tell which one is at fault when something fails:

| Credential | Who holds it | Placeholder in checkpoints |
| :- | :- | :- |
| Provider credential | The gateway, which forwards it to the upstream provider | Configured on the gateway; never appears in client commands |
| Gateway administrative credential | You, if your gateway product issues one for its admin or test interface | `<gateway-key>` |
| Developer key | Each developer, issued by the gateway in [Issue developer credentials](#issue-developer-credentials) | `<developer-key>` |

### Confirm the gateway routes your models

To confirm the gateway routes your models to your provider's API, send a minimal request. It needs two values from your deployment:

* `<gateway-key>` is an administrative, test, or developer key that the gateway accepts. If your gateway has no separate admin credential, [issue yourself a developer key](#issue-developer-credentials) first
* `model` is a Claude model name your gateway is configured to route

To send the request from your shell, replace the example URL with your gateway's and substitute both values:

> [tab] Bash or Zsh
>
> ```bash theme={null}
> curl -sS -w '\n%{http_code}\n' -X POST "https://llm-gateway.example.com/v1/messages" \
>   -H "Authorization: Bearer <gateway-key>" \
>   -H "anthropic-version: 2023-06-01" \
>   -H "content-type: application/json" \
>   -d '{"model": "claude-sonnet-4-6", "max_tokens": 1, "messages": [{"role": "user", "content": "."}]}'
> ```

> [tab] PowerShell
>
> ```powershell theme={null}
> Invoke-RestMethod -Method Post -Uri "https://llm-gateway.example.com/v1/messages" `
>   -Headers @{ "Authorization" = "Bearer <gateway-key>"; "anthropic-version" = "2023-06-01" } `
>   -ContentType "application/json" `
>   -Body '{"model": "claude-sonnet-4-6", "max_tokens": 1, "messages": [{"role": "user", "content": "."}]}'
> ```

**Checkpoint**: the response shows whether the gateway reached the provider:

* **`200` with a `content` field**: the gateway reached the provider. To confirm which model answered, check the gateway's logs, because a prefix or catch-all rule can route the name to a different model
* **An error that names the model**: check that the gateway routes that name and the provider serves it
* **Any other `404`**: check the URL path and that the gateway routes the name
* **`401` from the gateway**: check the key, and send it in the `x-api-key` header if your gateway reads that header
* **`401` from the provider**: the gateway's provider credential is wrong or expired

Repeat the request for each model name Claude Code will request, including its [background model](#what-to-distribute).
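
One way to repeat the check is a loop that prints a status code per model and fails if any model doesn't return `200`. This is a minimal sketch, assuming a bearer-token gateway; `check_models` is a hypothetical helper name.

```bash
# check_models is a hypothetical helper, not part of Claude Code.
# Usage: check_models <base-url> <key> <model> [<model> ...]
check_models() {
  base=$1
  key=$2
  shift 2
  failed=0
  for model in "$@"; do
    body=$(printf '{"model": "%s", "max_tokens": 1, "messages": [{"role": "user", "content": "."}]}' "$model")
    # Assumption: the gateway reads Authorization; use x-api-key if yours reads that header.
    # curl reports 000 when it gets no HTTP response.
    code=$(curl -sS -o /dev/null -w '%{http_code}' -X POST "$base/v1/messages" \
      -H "Authorization: Bearer $key" \
      -H "anthropic-version: 2023-06-01" \
      -H "content-type: application/json" \
      -d "$body")
    echo "$model $code"
    [ "$code" = 200 ] || failed=1
  done
  return "$failed"
}
```

The loop discards response bodies, so re-run the full request for any model that fails to read its error.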

> [!NOTE]
>
> Avoid serving the gateway behind a redirect. A redirect can drop the request body or strip the credential header on inference requests, and [model discovery](/docs/en/llm-gateway-protocol#model-discovery) treats any redirect as a failure so the credential cannot leak to a redirect target.
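
`curl` doesn't follow redirects unless you pass `-L`, so it can show whether the address answers directly. This sketch assumes the redirect applies to unauthenticated `GET` requests too, which is typical of host-level or HTTP-to-HTTPS rules but not guaranteed; `check_no_redirect` is a hypothetical helper name.

```bash
# check_no_redirect is a hypothetical helper, not part of Claude Code.
# Usage: check_no_redirect <base-url>
check_no_redirect() {
  for endpoint in /v1/messages /v1/models; do
    # Assumption: a redirect shows up on a GET sent without credentials.
    result=$(curl -sS -o /dev/null -w '%{http_code} %{redirect_url}' "$1$endpoint")
    case "$result" in
      000*) echo "$endpoint unreachable"; return 1 ;;
      3*)   echo "$endpoint redirects: $result"; return 1 ;;
    esac
  done
  echo "no redirect"
}
```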

### Issue developer credentials

If developers will [sign in with their company accounts](#set-up-sign-in-with-company-accounts), issue one key to test the gateway with.

Otherwise, create a key per developer at the gateway, so you can attribute usage and offboard developers individually.

Confirm a freshly issued key works against the gateway with the same request as [Confirm the gateway routes your models](#confirm-the-gateway-routes-your-models), replacing `<gateway-key>` with the new `<developer-key>`:

> [tab] Bash or Zsh
>
> ```bash theme={null}
> curl -sS -w '\n%{http_code}\n' -X POST "https://llm-gateway.example.com/v1/messages" \
>   -H "Authorization: Bearer <developer-key>" \
>   -H "anthropic-version: 2023-06-01" \
>   -H "content-type: application/json" \
>   -d '{"model": "claude-sonnet-4-6", "max_tokens": 1, "messages": [{"role": "user", "content": "."}]}'
> ```

> [tab] PowerShell
>
> ```powershell theme={null}
> Invoke-RestMethod -Method Post -Uri "https://llm-gateway.example.com/v1/messages" `
>   -Headers @{ "Authorization" = "Bearer <developer-key>"; "anthropic-version" = "2023-06-01" } `
>   -ContentType "application/json" `
>   -Body '{"model": "claude-sonnet-4-6", "max_tokens": 1, "messages": [{"role": "user", "content": "."}]}'
> ```

**Checkpoint**: a `200` with a `content` field means the developer key reaches the gateway and the gateway forwards it. A `401` here, when [the previous step](#confirm-the-gateway-routes-your-models) succeeded, means the developer key is wrong or hasn't taken effect at the gateway yet.
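
If you aren't sure which header the gateway reads, try the key in both and note which one succeeds, because that decides the variable developers set. This is a sketch under the assumption that a `200` on one header is enough to pick it; `pick_auth_variable` is a hypothetical helper name.

```bash
# pick_auth_variable is a hypothetical helper, not part of Claude Code.
# Usage: pick_auth_variable <base-url> <developer-key> <model>
pick_auth_variable() {
  body=$(printf '{"model": "%s", "max_tokens": 1, "messages": [{"role": "user", "content": "."}]}' "$3")
  # Try the bearer header first, then x-api-key.
  for header in "Authorization: Bearer $2" "x-api-key: $2"; do
    code=$(curl -sS -o /dev/null -w '%{http_code}' -X POST "$1/v1/messages" \
      -H "$header" \
      -H "anthropic-version: 2023-06-01" \
      -H "content-type: application/json" \
      -d "$body")
    if [ "$code" = 200 ]; then
      # Print the variable that makes Claude Code send the working header.
      case "$header" in
        Authorization*) echo "ANTHROPIC_AUTH_TOKEN" ;;
        *)              echo "ANTHROPIC_API_KEY" ;;
      esac
      return 0
    fi
  done
  echo "neither header returned 200" >&2
  return 1
}
```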

### Test Claude Code against the gateway

Run Claude Code through the gateway yourself before distributing anything, using the same configuration the rollout will deliver fleet-wide. Set these variables directly in a terminal, not in a `.env` or settings file. They last only for that terminal session, so closing it returns your machine to its normal configuration. Use `ANTHROPIC_API_KEY` instead of `ANTHROPIC_AUTH_TOKEN` if your gateway reads the `x-api-key` header:

> [tab] Bash or Zsh
>
> ```bash theme={null}
> export ANTHROPIC_BASE_URL=https://llm-gateway.example.com
> export ANTHROPIC_AUTH_TOKEN="<developer-key>"
> ```

> [tab] PowerShell
>
> ```powershell theme={null}
> $env:ANTHROPIC_BASE_URL = "https://llm-gateway.example.com"
> $env:ANTHROPIC_AUTH_TOKEN = "<developer-key>"
> ```

Then send a one-shot prompt through the gateway:

```bash theme={null}
claude -p "Reply with one word: connected"
```

**Checkpoint**: the prompt returns a response, and the request appears in the gateway's log as a `POST` to the `/v1/messages` path with status `200`. Claude Code appends a query string such as `?beta=true`, so match on the path, not the full URL. If the prompt fails, check the failure message:

* `Not logged in`: check the gateway log. If it's empty, no credential reached the session and no request left the machine; re-run the exports in the shell you're testing from. If it shows a `401` from the gateway naming `x-api-key`, the gateway expects keys in that header instead; switch to `ANTHROPIC_API_KEY`. If it shows a `401` from `api.anthropic.com` or your provider's endpoint, fix the provider credential the gateway holds
* `Failed to authenticate. API Error: 401`: a credential was sent and rejected, and the gateway log says where. A `401` naming `api.anthropic.com` or your provider's endpoint means the developer key worked and the gateway reached the upstream, but the provider credential the gateway holds is wrong or a placeholder
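
Matching on the path means dropping the query string before comparing. The sketch below assumes a hypothetical log with one `<method> <url> <status>` entry per line; real gateway logs differ, so adjust the field numbers. `count_by_status` is an illustrative name.

```bash
# count_by_status is a hypothetical helper, not part of Claude Code.
# Assumption: each log line looks like "POST /v1/messages?beta=true 200".
# Usage: count_by_status <log-file>
count_by_status() {
  awk '
    $1 == "POST" {
      path = $2
      sub(/\?.*/, "", path)                  # drop the query string
      if (path ~ /\/v1\/messages$/) n[$3]++  # count per status code
    }
    END { for (status in n) print status, n[status] }
  ' "$1" | sort
}
```

Empty output means no matching request appears in the log.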

A wrong or unreachable base URL produces a different symptom: Claude Code [retries the connection with backoff](/docs/en/errors#automatic-retries) and can sit with no output for several minutes before reporting an error. If the command appears to hang, check the gateway log instead of waiting; no arriving request means `ANTHROPIC_BASE_URL` doesn't point at the gateway.
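
To avoid the wait, check the base URL with a time-limited request first. This is a minimal sketch; `gateway_reachable` and the 10-second limit are assumptions, and any HTTP status shows only that a server answered, not that it's your gateway.

```bash
# gateway_reachable is a hypothetical helper; 10 seconds is an assumed limit.
gateway_reachable() {
  # curl reports 000 when DNS, TLS, or the connection fails before a response.
  code=$(curl -s -o /dev/null -w '%{http_code}' --max-time 10 \
    "$ANTHROPIC_BASE_URL/v1/messages")
  if [ "$code" = 000 ]; then
    echo "no response from $ANTHROPIC_BASE_URL" >&2
    return 1
  fi
  echo "answered with HTTP $code"
}
```

Run it as `gateway_reachable && claude -p "Reply with one word: connected"` so the prompt starts only after the address responds.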

### Distribute the configuration

Every developer machine needs the gateway address and a credential. You can distribute them centrally through [managed settings](/docs/en/managed-settings#delivery-mechanisms) or give developers the values to set themselves.

#### What to distribute

The same set of variables applies whichever path you choose. Most rollouts only need `ANTHROPIC_BASE_URL` and a credential; include the conditional rows when your gateway setup calls for them.

| Variable or setting | What it does | Include when |
| :- | :- | :- |
| `ANTHROPIC_BASE_URL` | Sends Claude Code's model requests to the gateway | Every rollout, unless you use a provider-specific base URL such as `ANTHROPIC_BEDROCK_BASE_URL` |
| `apiKeyHelper`, or a credential in `ANTHROPIC_AUTH_TOKEN` or `ANTHROPIC_API_KEY` | Authenticates each request to the gateway. The helper runs a command to fetch the key; the variables hold a static key, sent as `Authorization: Bearer` and `x-api-key` respectively | One of the three, unless developers sign in with their company accounts |
| [`inferenceIdpOidc`](/docs/en/settings-reference#inferenceidpoidc) | Lets developers [sign in with their company accounts](#set-up-sign-in-with-company-accounts). Requires Claude Code v2.1.347 or later | You distribute through managed settings, and your gateway accepts tokens from your identity provider |
| `ANTHROPIC_CUSTOM_HEADERS` | Adds extra HTTP headers to every API request | Your gateway requires a tenant or routing header on every request |
| `CLAUDE_CODE_GATEWAY_HINT_HEADERS` | Sends the [gateway hint headers](/docs/en/llm-gateway-protocol#gateway-hint-headers), which classify each request for routing and scheduling decisions at the gateway. Requires Claude Code v2.1.273 or later | Your gateway reads the hint headers |
| `CLAUDE_CODE_ENABLE_GATEWAY_MODEL_DISCOVERY` | Queries the gateway's `/v1/models` at startup and adds the returned IDs that contain `claude` or `anthropic` to the `/model` picker | Your gateway serves `/v1/models` and you want developers' pickers populated from it |
| `CLAUDE_CODE_DISABLE_EXPERIMENTAL_BETAS` | Stops Claude Code from sending pre-release capability headers and body fields. [Disable pre-release capabilities](/docs/en/llm-gateway-protocol#disable-pre-release-capabilities) covers the exact scope | Your gateway forwards to an upstream on Amazon Bedrock or Google Cloud's Agent Platform that rejects beta fields. See [Gateway requirements](#gateway-requirements) |
| `CLAUDE_CODE_SKIP_FAST_MODE_NETWORK_ERRORS` or `CLAUDE_CODE_SKIP_FAST_MODE_ORG_CHECK` | Restores [fast mode](/docs/en/fast-mode) when its availability check fails, is intercepted, or is skipped for lack of an Anthropic credential. The check calls `api.anthropic.com` directly rather than following `ANTHROPIC_BASE_URL` | Your organization uses fast mode, and either developers authenticate with `ANTHROPIC_AUTH_TOKEN` alone or with a gateway-issued key in `ANTHROPIC_API_KEY` or from an `apiKeyHelper`, or your network blocks or intercepts direct requests to `api.anthropic.com`. [Use fast mode behind proxies and LLM gateways](/docs/en/fast-mode#use-fast-mode-behind-proxies-and-llm-gateways) covers which of the two variables matches your configuration |
| `ANTHROPIC_MODEL` or [`ANTHROPIC_DEFAULT_HAIKU_MODEL`](/docs/en/model-config) | Sets which model name Claude Code requests for the main session and for background traffic, respectively | Your gateway routes model names that don't match Claude Code's defaults, or you route [background functionality](/docs/en/model-config#environment-variables) to a different model. Route both the override names and the built-in model IDs Claude Code requests when no override is set, since some background sub-calls request a built-in ID regardless of the override |
| `ANTHROPIC_BEDROCK_BASE_URL`, `ANTHROPIC_VERTEX_BASE_URL`, `ANTHROPIC_FOUNDRY_BASE_URL`, or `ANTHROPIC_AWS_BASE_URL` with the [variables for that provider](/docs/en/llm-gateway-connect#route-to-a-cloud-provider-through-a-gateway) | Points Claude Code at the gateway through a provider-specific base URL. For Amazon Bedrock and Google Cloud's Agent Platform, requests also switch to that provider's native format | Your gateway fronts Amazon Bedrock, Google Cloud's Agent Platform, Microsoft Foundry, or the Claude Platform on AWS; see [API formats](/docs/en/llm-gateway-protocol#api-formats) |

#### Distribute through managed settings

Deliver the variables through the `env` block of a [managed settings file](/docs/en/managed-settings#delivery-mechanisms), pushed by MDM, registry policy, or configuration management:

```json theme={null}
{
  "env": {
    "ANTHROPIC_BASE_URL": "https://llm-gateway.example.com"
  },
  "apiKeyHelper": "/usr/local/bin/get-gateway-key"
}
```

Add the conditional variables from the table to the same `env` block.
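
For example, a gateway that needs a tenant header and serves `/v1/models` might use a file like the one this sketch stages. The `X-Tenant` header is hypothetical, and the `Name: Value` header format and the `"1"` on-switch are assumptions to confirm against the variable reference.

```bash
# Stage the file in a temporary directory before handing it to your MDM.
staging=$(mktemp -d)

# Assumptions: X-Tenant is a hypothetical header, headers use "Name: Value",
# and "1" turns model discovery on.
cat > "$staging/managed-settings.json" <<'EOF'
{
  "env": {
    "ANTHROPIC_BASE_URL": "https://llm-gateway.example.com",
    "ANTHROPIC_CUSTOM_HEADERS": "X-Tenant: example-team",
    "CLAUDE_CODE_ENABLE_GATEWAY_MODEL_DISCOVERY": "1"
  },
  "apiKeyHelper": "/usr/local/bin/get-gateway-key"
}
EOF
echo "staged $staging/managed-settings.json"
```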

> [!NOTE]
>
> If your organization also uses server-managed settings, they can [take precedence over the managed settings file](/docs/en/server-managed-settings#settings-precedence). The file's `apiKeyHelper` and [`ANTHROPIC_BASE_URL`](/docs/en/server-managed-settings#per-key-exceptions-across-managed-sources) can then stop applying. If Claude Code refuses prompts from developers with a saved claude.ai login, see [When a machine's `apiKeyHelper` isn't in effect](/docs/en/server-managed-settings#machine-apikeyhelper-not-in-effect).

Don't include `forceLoginMethod`, `forceLoginOrgUUID`, or `forceLoginGatewayUrl` in managed settings alongside a gateway credential. `forceLoginMethod` or `forceLoginOrgUUID`, with any value, blocks `ANTHROPIC_API_KEY`, `ANTHROPIC_AUTH_TOKEN`, and `apiKeyHelper` at startup, and developers can't proceed. They see `This machine's managed settings require a first-party login`, or [`Administrator policy requires a Cloud gateway sign-in`](/docs/en/errors#administrator-policy-requires-a-cloud-gateway-sign-in) when the file sets `forceLoginMethod` to `"gateway"` or sets `forceLoginGatewayUrl`.
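
A pre-deployment check can catch these keys before the file reaches developers. This is a text-matching sketch rather than a JSON parser, and `check_no_forced_login` is a hypothetical helper name.

```bash
# check_no_forced_login is a hypothetical helper, not part of Claude Code.
# Usage: check_no_forced_login <managed-settings-file>
check_no_forced_login() {
  # Treat a missing file as an error instead of a pass.
  [ -r "$1" ] || { echo "cannot read $1" >&2; return 2; }
  # Print each line that sets one of the three keys, then fail.
  if grep -nE '"forceLogin(Method|OrgUUID|GatewayUrl)"[[:space:]]*:' "$1"; then
    echo "remove these keys before pairing the file with a gateway credential" >&2
    return 1
  fi
}
```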

For the credential, distribute one [`apiKeyHelper`](/docs/en/llm-gateway-connect#rotate-credentials-with-apikeyhelper) command in the managed settings file as shown above; the command authenticates to your secrets store as the local developer, so each machine receives its own key. Alternatively, deliver each developer their key through your existing secrets process and have them set `ANTHROPIC_AUTH_TOKEN` themselves.
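
A helper such as `get-gateway-key` can be a short script that prints the key and nothing else. This is a minimal sketch: `secrets-cli`, its `read` subcommand, and the `llm-gateway/<user>` path are hypothetical stand-ins for your secrets store's client.

```bash
# Stage the helper in a temporary directory before packaging it.
staging=$(mktemp -d)

cat > "$staging/get-gateway-key" <<'EOF'
#!/bin/sh
set -eu
# Hypothetical client and path: replace with your secrets store's command.
key=$(secrets-cli read "llm-gateway/$(id -un)")
# Fail instead of printing an empty credential; diagnostics go to stderr.
[ -n "$key" ] || { echo "get-gateway-key: empty key" >&2; exit 1; }
printf '%s\n' "$key"
EOF
chmod 755 "$staging/get-gateway-key"
```

Keeping diagnostics on stderr leaves stdout holding only the key.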

Some environments need separate delivery:

* The desktop app reads gateway routing from its third-party inference configuration; deploy that file through MDM alongside managed settings so desktop sessions route through the gateway too. See the [desktop third-party configuration docs](https://claude.com/docs/third-party/claude-desktop/configuration) and the [desktop gateway docs](https://claude.com/docs/third-party/claude-desktop/gateway)
* CI runners need `ANTHROPIC_BASE_URL` and the credential set in the [runner's environment](/docs/en/llm-gateway-connect#configure-each-surface)
* WSL on managed Windows machines reads the Windows managed settings only when [`wslInheritsWindowsSettings`](/docs/en/settings-reference#wslinheritswindowssettings) is `true`
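
On a CI runner, a guard step can stop the job early when either value is missing. This sketch assumes the runner uses a static key in one of the two credential variables; `require_gateway_env` is a hypothetical helper name.

```bash
# require_gateway_env is a hypothetical helper for CI jobs.
require_gateway_env() {
  if [ -z "${ANTHROPIC_BASE_URL:-}" ]; then
    echo "ANTHROPIC_BASE_URL is not set" >&2
    return 1
  fi
  # Assumption: a static key, so one of these two variables must be non-empty.
  if [ -z "${ANTHROPIC_AUTH_TOKEN:-}${ANTHROPIC_API_KEY:-}" ]; then
    echo "no gateway credential is set" >&2
    return 1
  fi
}
```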

#### Set up sign-in with company accounts

If developers reach your gateway through `ANTHROPIC_BASE_URL` and the gateway accepts tokens from your identity provider, they can sign in with their company accounts instead of using a gateway key. This works with Microsoft Entra ID, Okta, and other OpenID Connect providers that don't require a client secret, and it requires Claude Code v2.1.347 or later.

To set up the sign-in, follow these steps:

**1. Register Claude Code with your identity provider**

Register Claude Code as a native or public client, and copy the client ID. If you already registered a client for Claude Desktop, register another one for Claude Code so that you can turn off each app's sign-in separately.

**2. Choose who can sign in**

Assign the application to the users or groups who can use your gateway. Microsoft Entra ID lets everyone in your tenant sign in until you [restrict the application](https://learn.microsoft.com/entra/identity-platform/howto-restrict-your-app-to-a-set-of-users).

**3. Add the redirect address**

Add the address that your identity provider sends developers back to after they sign in:

* **Microsoft Entra ID**: under **Mobile and desktop applications**, add `http://127.0.0.1/gateway-sign-in/callback`. If the portal refuses the address, add it in the app manifest as a redirect URI for a public client
* **Okta, or another provider that requires an exact port**: choose a port, such as `53180`, and add `http://127.0.0.1:53180/gateway-sign-in/callback`

**4. Have your gateway check each token**

Have your gateway check the signature, issuer, expiry, and audience (the `aud` claim) of every token from your identity provider. To keep out tokens issued for other applications, accept only these audiences:

* **ID token**: Claude Code's client ID, or Claude Desktop's if the gateway serves both
* **Access token**, if you switch to one under **Choose which token to send**: the audience assigned to your gateway
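
When the gateway rejects a token, reading its claims shows which `aud` and issuer it carries. This debugging sketch assumes the token is a signed JWT and that your `base64` accepts `-d`; it only decodes the payload and doesn't verify the signature, so it can't replace the gateway's check. `jwt_payload` is a hypothetical helper name.

```bash
# jwt_payload is a hypothetical debugging helper. It does NOT verify the token.
# Usage: jwt_payload <token>
jwt_payload() {
  # The payload is the second dot-separated part; map base64url to base64.
  p=$(printf '%s' "$1" | cut -d . -f 2 | tr '_-' '/+')
  # Restore the padding that base64url omits.
  case $(( ${#p} % 4 )) in
    2) p="$p==" ;;
    3) p="$p=" ;;
  esac
  printf '%s' "$p" | base64 -d
}
```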

**5. Write the sign-in settings**

To point Claude Code at your gateway and identity provider, set the gateway's address and [`inferenceIdpOidc`](/docs/en/settings-reference#inferenceidpoidc), as in this example:

```json managed-settings.json theme={null}
{
  "env": {
    "ANTHROPIC_BASE_URL": "https://llm-gateway.example.com"
  },
  "inferenceIdpOidc": {
    "clientId": "YOUR_CLIENT_ID",
    "issuer": "https://YOUR_ORG.okta.com",
    "redirectPort": 53180
  }
}
```

For Microsoft Entra ID, omit `redirectPort` and set `issuer` to `https://login.microsoftonline.com/YOUR_TENANT_ID/v2.0`.
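
Applied to the example above, the Entra ID variant might look like the file this sketch stages. `YOUR_CLIENT_ID` and `YOUR_TENANT_ID` remain placeholders, and the temporary directory is only an assumed staging location.

```bash
# Assumed staging location; deploy the file through your usual mechanism.
staging=$(mktemp -d)

# Entra ID: tenant-specific v2.0 issuer, with the redirect port key left out.
cat > "$staging/managed-settings.json" <<'EOF'
{
  "env": {
    "ANTHROPIC_BASE_URL": "https://llm-gateway.example.com"
  },
  "inferenceIdpOidc": {
    "clientId": "YOUR_CLIENT_ID",
    "issuer": "https://login.microsoftonline.com/YOUR_TENANT_ID/v2.0"
  }
}
EOF
echo "staged $staging/managed-settings.json"
```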

**6. Choose which token to send**

Claude Code sends the gateway an ID token in the `Authorization: Bearer` header. If your gateway needs an access token, add [`bearerTokenType` and `scopes`](/docs/en/settings-reference#inferenceidpoidc) to `inferenceIdpOidc`, and have the gateway check for its own audience.

**7. Deploy the sign-in settings**

To turn on the sign-in, deploy the settings in one [managed settings file or device-wide MDM policy](/docs/en/managed-settings#delivery-mechanisms). Two cases determine where they go:

* **If you already have a device-wide MDM policy for Claude Code**: add the settings to that policy, because Claude Code then reads `inferenceIdpOidc` only from there
* **If you use a [policy helper](/docs/en/settings-reference#policyhelper)**: add the settings to the MDM policy or managed settings file that names the helper

**8. Tell developers how to sign in**

On each computer, developers sign in as follows:

* **Terminal**: run `claude`, then run `/login` if the sign-in screen doesn't open by itself. Press Enter, and sign in on the page that opens in the browser
* **VS Code**: send a message. On the sign-in screen that opens, click **Cloud gateway**, then **Sign in**

Use different settings on the following machines:

* **CI runners, [self-hosted runners](/docs/en/self-hosted-environments), and other machines where nobody can sign in**: omit `inferenceIdpOidc`. For CI runners, set a [credential](/docs/en/llm-gateway-connect#configure-each-surface) in its place
* **Machines with a Claude Code version before v2.1.347**: keep the credential they use now, such as an [`apiKeyHelper`](/docs/en/settings-reference#apikeyhelper), until they update. Earlier versions ignore `inferenceIdpOidc`
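
To sort machines by version, compare the numbers field by field, since a plain string comparison puts `2.1.99` after `2.1.347`. This is a sketch assuming three-part numeric versions; `version_at_least` is a hypothetical helper name.

```bash
# version_at_least is a hypothetical helper for major.minor.patch versions.
# Usage: version_at_least <installed> <required>; exits 0 when installed >= required.
version_at_least() {
  awk -v have="$1" -v need="$2" 'BEGIN {
    split(have, h, /\./)
    split(need, n, /\./)
    # The first field that differs decides the result.
    for (i = 1; i <= 3; i++) {
      if (h[i] + 0 > n[i] + 0) exit 0
      if (h[i] + 0 < n[i] + 0) exit 1
    }
    exit 0
  }'
}
```

Assuming `claude --version` prints the version number first, `version_at_least "$(claude --version | cut -d ' ' -f 1)" 2.1.347` succeeds on machines that can use the sign-in settings.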

**Checkpoint**: have a developer sign in and run `/status`. The `Gateway sign-in` line names their account.

#### The HIPAA configuration behind a gateway

Sessions that go through a gateway aren't eligible for the HIPAA configuration. [Check how developers sign in and connect](/docs/en/hipaa-setup#check-how-developers-sign-in-and-connect) lists the sign-in and connection methods that are eligible.

To restrict features for those sessions in the managed settings file, use the keys in [Map egress paths to managed controls and events](/docs/en/monitoring-usage#map-egress-paths-to-managed-controls-and-events). These keys don't make a session eligible for the HIPAA configuration, and they don't cover everything the configuration changes. For example:

* **Cloud sessions**: no managed key turns them off. See [Admin console controls](/docs/en/desktop#admin-console-controls)
* **Anthropic credentials in child processes**: the HIPAA configuration [removes them](/docs/en/hipaa-setup#anthropic-credentials-in-commands-hooks-and-mcp-servers) from the processes Claude Code starts, and no settings key does only that

Don't use `CLAUDE_CODE_DISABLE_NONESSENTIAL_TRAFFIC` in place of these keys. It turns off some of these features, but it also turns off the auto-updater, and it leaves WebFetch on.

#### Hand developers the values to set themselves

If you don't have managed-settings distribution in place, send each developer what they need to follow the [connect page](/docs/en/llm-gateway-connect#configure-claude-code-yourself):

* The gateway URL
* Their personal credential
* The variable to put the credential in:
  * `ANTHROPIC_AUTH_TOKEN` for a bearer-token gateway
  * `ANTHROPIC_API_KEY` for an `x-api-key` gateway
* Any conditional variables from the [What to distribute table](#what-to-distribute), with their values

**Checkpoint**: on a developer machine, check that the configuration arrived:

* `claude` starts a session without showing the login screen. With [company sign-in](#set-up-sign-in-with-company-accounts), developers see the **Sign in to your organization's gateway** screen during first-run setup, or when they run `/login`
* On the **Status** tab of `/status`, a base URL line, such as `Anthropic base URL`, shows the gateway address. For managed distribution, the `Setting sources` line includes managed settings

If there's no base URL line, the configuration didn't reach the machine. For a login screen other than the company sign-in screen, check that the settings file or variables arrived, then see [Troubleshoot gateway errors](/docs/en/llm-gateway-connect#troubleshoot-gateway-errors).

### Verify the rollout

Confirm everything works from a developer machine, not the gateway host, so the test covers the network path developers use. Send a streaming request, which checks the endpoint, streaming pass-through, and model routing at once:

> [tab] Bash or Zsh
>
> ```bash theme={null}
> curl -N -X POST "https://llm-gateway.example.com/v1/messages" \
>   -H "Authorization: Bearer <developer-key>" \
>   -H "anthropic-version: 2023-06-01" \
>   -H "content-type: application/json" \
>   -d '{"model": "claude-sonnet-4-6", "max_tokens": 16, "stream": true, "messages": [{"role": "user", "content": "count to 3"}]}'
> ```

> [tab] PowerShell
>
> ```powershell theme={null}
> $body = '{"model": "claude-sonnet-4-6", "max_tokens": 16, "stream": true, "messages": [{"role": "user", "content": "count to 3"}]}'
> $body | curl.exe -N -X POST "https://llm-gateway.example.com/v1/messages" `
>   -H "Authorization: Bearer <developer-key>" `
>   -H "anthropic-version: 2023-06-01" `
>   -H "content-type: application/json" `
>   --data-binary '@-'
> ```

You should see `data:` lines arrive incrementally. If the whole response arrives at once after a pause, the gateway is buffering, which stalls Claude Code. For an error, see the [routing checkpoint](#confirm-the-gateway-routes-your-models). Repeat the request for each model name.
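
A 16-token reply can finish too quickly to judge by eye. One rough alternative is to request a longer reply and count how many distinct seconds the `data:` lines span. The `stream_spread` name, the prompt, and the 512-token limit are assumptions.

```bash
# stream_spread is a hypothetical helper; the prompt and token limit are arbitrary.
# Usage: stream_spread <base-url> <developer-key> <model>
stream_spread() {
  body=$(printf '{"model": "%s", "max_tokens": 512, "stream": true, "messages": [{"role": "user", "content": "count to 200"}]}' "$3")
  # Record the arrival second of each data line, then count distinct seconds.
  curl -sS -N -X POST "$1/v1/messages" \
    -H "Authorization: Bearer $2" \
    -H "anthropic-version: 2023-06-01" \
    -H "content-type: application/json" \
    -d "$body" |
    while IFS= read -r line; do
      case "$line" in data:*) date +%s ;; esac
    done | sort -u | wc -l | tr -d ' '
}
```

A count of 1 or 2 for a request that took several seconds suggests buffering, and 0 means no events arrived.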

Then start `claude` and send a message. If you see one of the following, take the matching action:

* The **Sign in to your organization's gateway** screen, or `You are not signed in to your organization's gateway`: sign in with your [company account](#set-up-sign-in-with-company-accounts). Press Enter on the screen, or run `/login` if you're in a session
* Another login screen, or `Not logged in` with nothing new in the gateway log: no gateway credential is in use. Check that the [configuration](#distribute-the-configuration) arrived, then see [Troubleshoot gateway errors](/docs/en/llm-gateway-connect#troubleshoot-gateway-errors)
* `Please run /login · API Error: 401`, `Not logged in`, or `Invalid API key` with a `401` in the gateway log: check who wrote the `401`. Fix the developer key or its header if the gateway wrote it, or the provider credential it holds if it came from `api.anthropic.com` or your provider's endpoint
* A one-time prompt to approve the key in `ANTHROPIC_API_KEY`: approve it if it's the developer key for a gateway that reads the `x-api-key` header

If your organization uses [fast mode](/docs/en/fast-mode), run `/fast`. If it reports fast mode as unavailable or disabled, find the message and its fix in [Use fast mode behind proxies and LLM gateways](/docs/en/fast-mode#use-fast-mode-behind-proxies-and-llm-gateways).

Finally, check the gateway's logs for the message you sent. The credential identifies the developer, and the [`x-claude-code-session-id` header](/docs/en/llm-gateway-protocol#request-headers) groups requests by session. If a feature fails, check the [gateway requirements](#gateway-requirements).

## Maintain the gateway

To keep the gateway working after rollout, watch for these changes:

| Change | Symptom when the gateway hasn't kept up | Action |
| :- | :- | :- |
| New Claude Code releases add `anthropic-beta` values and request body fields | The gateway log shows `400` responses after developers update Claude Code; see [feature pass-through](/docs/en/llm-gateway-protocol#feature-pass-through) | Forward `anthropic-*` headers and request bodies verbatim; test new Claude Code releases against the gateway before they reach developers, checking the areas in [Plan Claude Code version upgrades](#plan-claude-code-version-upgrades) |
| New Claude models become available | Developers who select the new model see a [`Switched to`](/docs/en/model-config#when-a-model-is-not-available-to-your-account) notice or an error such as [`There's an issue with the selected model`](/docs/en/errors#theres-an-issue-with-the-selected-model) | Add the model name to the gateway's routing configuration, then re-run the [routing check](#confirm-the-gateway-routes-your-models). If you distribute `ANTHROPIC_MODEL` or the default-model variables, update the managed settings |
| Credentials expire or need rotation | All developer requests start failing with `401` from the upstream | Rotate the gateway's provider credential on its own schedule; developer keys rotate at the gateway, and an [`apiKeyHelper`](/docs/en/llm-gateway-connect#rotate-credentials-with-apikeyhelper) handles per-developer rotation without redistributing settings |

When sizing per-key rate limits, account for Claude Code's [automatic retries](/docs/en/errors#automatic-retries) of temporary `429` responses and other transient failures.
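
As a rough upper bound, each request can reach the gateway once plus once per retry. The numbers in this sketch are hypothetical, not Claude Code defaults, and backoff spreads retries over time, so the real peak is usually lower.

```bash
# peak_rpm is a hypothetical helper: requests per minute x (1 + retries).
peak_rpm() {
  echo $(( $1 * (1 + $2) ))
}

# Assumed inputs: 30 requests per minute, each retried 3 times.
peak_rpm 30 3   # prints 120
```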

### Plan Claude Code version upgrades

Some Claude Code behavior is built into the installed version rather than set at your gateway, so moving developers to a new release can change behavior across your deployment even when the gateway configuration hasn't changed. To control when that happens, pin developers to a tested version with [`requiredMaximumVersion`](/docs/en/settings-reference#requiredmaximumversion), or with [`DISABLE_UPDATES`](/docs/en/setup#disable-auto-updates) if you distribute Claude Code through your own channel. Before you raise the pin, read the new release's [changelog](/docs/en/changelog) entry and [test it against the gateway](#test-claude-code-against-the-gateway).

When you test a release, check for [`400` errors that name a new field](#maintain-the-gateway). The table below covers version-dependent changes that don't produce an error, with the setting that keeps each one constant across upgrades.

| Area | What can change when developers upgrade | Setting that keeps it constant |
| :- | :- | :- |
| Feature-flag defaults | Sessions that [don't fetch feature flags from Anthropic](/docs/en/env-vars#features-that-need-feature-flag-fetching), such as sessions on a cloud provider or with telemetry turned off, use the flag defaults built into the installed version. When a release changes one of those defaults, the behavior changes for those developers as soon as they upgrade | The version pin itself, `requiredMaximumVersion` or `DISABLE_UPDATES` |
| Model capability assumptions | A model ID that the installed version doesn't recognize, such as the gateway alias `prod-opus`, runs on default assumptions for [adaptive reasoning](/docs/en/model-config#adaptive-reasoning-and-fixed-thinking-budgets), the effort parameter, and the [context window](/docs/en/model-config#correct-the-window-for-a-gateway-or-custom-model-id) until a later version recognizes the ID or you map it | Route Anthropic model IDs at the gateway, or add a [`modelOverrides`](/docs/en/model-config#override-model-ids-per-version) entry that maps the Anthropic model ID to your alias. On a cloud provider connection, you can instead [declare a pinned model's capabilities](/docs/en/model-config#customize-pinned-model-display-and-capabilities) |
| Default model and aliases | The model that new sessions start on by default, and the models that aliases such as `opus` and `sonnet` resolve to, are [built into each version](/docs/en/model-config#pin-models-for-third-party-deployments) and can change when developers upgrade | [`ANTHROPIC_DEFAULT_MODEL`](/docs/en/model-config#set-a-default-model-for-new-sessions) for the model new sessions start on, and the [`ANTHROPIC_DEFAULT_*_MODEL` variables](/docs/en/model-config#environment-variables), such as `ANTHROPIC_DEFAULT_OPUS_MODEL`, for what each alias resolves to. `ANTHROPIC_DEFAULT_MODEL` requires Claude Code v2.1.236 or later |
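
Combining the version pin with the model variables might look like the file this sketch stages. The pinned version is only an example, and the plain version-string format for `requiredMaximumVersion` is an assumption to confirm in the settings reference.

```bash
# Assumed staging location; deploy the file through your usual mechanism.
staging=$(mktemp -d)

# Assumptions: 2.1.347 stands in for the version you tested, written as a plain
# version string, and the gateway routes claude-sonnet-4-6.
cat > "$staging/managed-settings.json" <<'EOF'
{
  "requiredMaximumVersion": "2.1.347",
  "env": {
    "ANTHROPIC_BASE_URL": "https://llm-gateway.example.com",
    "ANTHROPIC_DEFAULT_MODEL": "claude-sonnet-4-6",
    "ANTHROPIC_DEFAULT_SONNET_MODEL": "claude-sonnet-4-6"
  },
  "apiKeyHelper": "/usr/local/bin/get-gateway-key"
}
EOF
echo "staged $staging/managed-settings.json"
```

Because the model variables are separate from the pin, raising `requiredMaximumVersion` later leaves the starting model and the `sonnet` alias unchanged.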

## Related resources

* [Connect Claude Code to an LLM gateway](/docs/en/llm-gateway-connect): the developer-facing setup steps, with per-surface configuration and a troubleshooting table you can hand to developers
* [Gateway compatibility guide](/docs/en/llm-gateway-protocol): the reference for gateway operators, covering endpoints, headers to forward, and the feature pass-through table
* [Which value Claude Code uses](/docs/en/settings#which-value-claude-code-uses): how managed, project, and user settings combine
* [Delivery mechanisms](/docs/en/managed-settings#delivery-mechanisms): where the managed file goes on each platform
* [Set up Claude Code for your organization](/docs/en/admin-setup): the wider rollout this gateway is one part of, including policy enforcement, usage visibility, and data handling