# Control MCP server access for your organization
Source: https://code.claude.com/docs/en/managed-mcp

Restrict which MCP servers users can add or connect to, or provide servers to every user, with managed configuration files, managed settings, allowlists, and denylists.

By default, anyone running Claude Code can connect any [MCP server](/docs/en/mcp) they choose. Anthropic reviews connectors against its [listing criteria](https://claude.com/docs/connectors/building/review-criteria) before adding them to the [Anthropic Directory](https://claude.ai/directory), but doesn't security-audit or manage any MCP server. As an administrator, you can restrict which servers run in your organization, from deploying a fixed approved set to disabling MCP entirely, and you can provide servers to every user.

These restrictions cover the servers Claude Code loads itself, including the claude.ai connectors it fetches. For the controls on connectors in cloud and desktop app sessions, see [How connectors reach Claude Code](/docs/en/mcp#how-connectors-reach-claude-code).

This page covers how to:

* [Choose a pattern](#choose-a-pattern) that matches how much control you need
* [Deploy a fixed server set with `managed-mcp.json`](#exclusive-control-with-managed-mcp-json), including how to [disable MCP entirely](#disable-mcp-entirely)
* [Provide servers through managed settings](#provide-servers-through-managed-settings) while users keep their own
* [Control servers with allowlists and denylists](#policy-based-control-with-allowlists-and-denylists)
* [Tell users what to expect](#how-restrictions-appear-to-users) when a restriction blocks a server
* [Monitor which servers your organization actually uses](#monitor-mcp-usage)

> [!NOTE]
>
> The [Security](/docs/en/security) page covers the MCP threat model and how to evaluate a server before approving it. [Decide what to enforce](/docs/en/admin-setup#decide-what-to-enforce) covers MCP restrictions alongside the other administrative controls.

## Choose a pattern

Claude Code supports a range of restriction levels. Each pattern uses one or more of the mechanisms covered below: `managed-mcp.json` for deploying a fixed set, the `managedMcpServers` managed setting for providing servers alongside the ones users add, and `allowedMcpServers`/`deniedMcpServers` for filtering what users configure.

| Pattern | What it does | Configure |
| :- | :- | :- |
| **Disable MCP** | No servers load except those that [load under exclusive control](#exclusive-control-with-managed-mcp-json) | `managed-mcp.json` with an empty server map |
| **Fixed deployment** | Every user gets the servers you list, and servers they configure in Claude Code don't load | `managed-mcp.json` with the servers you want |
| **Provided servers** | Every user gets the remote servers you list and keeps their own | `managedMcpServers` in managed settings |
| **Approved catalog** | Publish a list of approved servers; users add the ones they want, and anything else is blocked | `allowedMcpServers` + `allowManagedMcpServersOnly: true` |
| **Plugin servers only** | Users can't add servers through `~/.claude.json` or `.mcp.json`; [skills-directory plugins](/docs/en/plugins/loading#skills-directory-plugins-blocked-by-managed-settings) stop loading as plugins, and servers from other plugins still load | [`strictPluginOnlyCustomization`](/docs/en/settings-reference#strictpluginonlycustomization) with `mcp` in the list |
| **Soft allowlist** | Enforce an allowlist that users can broaden in their own settings | `allowedMcpServers` without `allowManagedMcpServersOnly` |
| **Denylist only** | Block known-bad servers | `deniedMcpServers` |
| **No restrictions** | Users add anything | Don't deploy any managed MCP configuration. If you use the [Enterprise Admin Console](https://claude.com/docs/third-party/claude-desktop/admin-console-claude-code), keep the **Allow local MCP servers** switch on |
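
As a minimal sketch of the **Plugin servers only** pattern, a managed settings file could lock just the `mcp` surface. This assumes the setting takes an array of surface names, as the table's "with `mcp` in the list" suggests; check the [`strictPluginOnlyCustomization`](/docs/en/settings-reference#strictpluginonlycustomization) reference for the exact shape:

```json theme={null}
{
  "strictPluginOnlyCustomization": ["mcp"]
}
```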

> [!NOTE]
>
> Claude Code doesn't have a built-in MCP server registry that users can browse and install from. For the approved-catalog pattern, share the approved list and its `claude mcp add` commands somewhere your users will find them, such as an internal wiki, or distribute the servers as plugins through a [managed plugin marketplace](/docs/en/plugins/org#restrict-what-users-can-install) so users can browse and install them from `/plugin`.

## Exclusive control with managed-mcp.json

When you deploy a `managed-mcp.json` file, the MCP servers that can still load include:

* The servers the file defines
* Servers you [provide through `managedMcpServers`](#provide-servers-through-managed-settings)
* In-process servers registered by the app that started the session, such as the VS Code extension's own server, or the desktop app's [connectors](/docs/en/mcp#how-connectors-reach-claude-code) and the [servers users add to it](#local-servers-in-claude-desktop)
* The server that Claude Code creates when a [mod](/docs/en/plugins/mods/overview) [adds tools](/docs/en/plugins/mods/api#add-a-tool). To block the tools that your users' mods add, [stop user-installed mods from loading](/docs/en/plugins/mods/admin#stop-user-installed-mods-from-loading).
* The built-in [Claude in Chrome](/docs/en/chrome) server, if you [allow it alongside the managed set](#allow-claude-in-chrome-alongside-the-managed-set)
* On a self-hosted runner with Claude Code v2.1.301 or later, the `claude-code-remote` server, with [only its repository tools](/docs/en/self-hosted-environments-configuration#turn-off-built-in-session-tools)

From their next launch, users can't use the servers in `.mcp.json` and `~/.claude.json` files or in [plugins](/docs/en/mcp#plugin-provided-mcp-servers). They also can't add servers with the [`--mcp-config` CLI flag](/docs/en/cli-reference#cli-flags). The file also suppresses the claude.ai connectors Claude Code fetches itself unless you [allow them alongside the managed set](#allow-claude-ai-connectors-alongside-the-managed-set).

### Deploy managed-mcp.json

`managed-mcp.json` is a standalone file, so it cannot be delivered through [server-managed settings](/docs/en/server-managed-settings). To deliver servers through managed settings instead, without exclusive control, use [`managedMcpServers`](#provide-servers-through-managed-settings).

Any process that can write to a system path with administrator privileges can deploy the file. Across a fleet, that usually means device management tooling, such as Jamf or a configuration profile on macOS, Group Policy or Intune on Windows, or your preferred fleet management tool on Linux. Claude Code looks for the file at one of these paths:

| Platform | Path |
| :- | :- |
| macOS | `/Library/Application Support/ClaudeCode/managed-mcp.json` |
| Linux and WSL | `/etc/claude-code/managed-mcp.json` |
| Windows | `C:\Program Files\ClaudeCode\managed-mcp.json` |

The file uses the same format as a project [`.mcp.json`](/docs/en/mcp#project-scope) file:

```json theme={null}
{
  "mcpServers": {
    "github": {
      "type": "http",
      "url": "https://api.githubcopilot.com/mcp/"
    },
    "sentry": {
      "type": "http",
      "url": "https://mcp.sentry.dev/mcp"
    },
    "company-internal": {
      "type": "stdio",
      "command": "/usr/local/bin/company-mcp-server",
      "args": ["--config", "/etc/company/mcp-config.json"],
      "env": {
        "COMPANY_API_URL": "https://internal.example.com"
      }
    }
  }
}
```

### Authenticate with per-user credentials

Any user on the machine can read `managed-mcp.json`, so don't store API keys or other credentials in its `env` blocks. Pass per-user credentials with one of these instead:

* [`${VAR}` expansion](/docs/en/mcp#environment-variable-expansion-in-mcp-json) to read secrets from each user's environment.
* [OAuth or per-user headers](/docs/en/mcp#authenticate-with-remote-mcp-servers) so each user authenticates as themselves.
* [`headersHelper`](/docs/en/mcp#use-dynamic-headers-for-custom-authentication) to generate credentials at connection time.
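
This minimal sketch shows the `${VAR}` approach with the `company-internal` server. `HYPOTHETICAL_API_TOKEN` is a hypothetical variable name, and the sketch assumes that each user sets it in their own environment and that the server reads its credential from it:

```json theme={null}
{
  "mcpServers": {
    "company-internal": {
      "type": "stdio",
      "command": "/usr/local/bin/company-mcp-server",
      "args": ["--config", "/etc/company/mcp-config.json"],
      "env": {
        "COMPANY_API_URL": "https://internal.example.com",
        "HYPOTHETICAL_API_TOKEN": "${HYPOTHETICAL_API_TOKEN}"
      }
    }
  }
}
```

The file holds only the reference, not the secret. Where you put the reference also affects [whether the server needs an allowlist entry](#how-allowlists-and-denylists-apply-to-the-managed-set): here it appears only in `env`.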

### Servers passed with `--mcp-config` or `--strict-mcp-config`

If Claude Code can read and parse a deployed `managed-mcp.json` and a session also receives servers through `--mcp-config`, what the user sees differs between a workstation and a cloud session:

* On a workstation, Claude Code exits at startup with `You cannot dynamically configure MCP servers when an enterprise MCP config is present`.
* In [cloud sessions](/docs/en/claude-code-on-the-web) on a host with the file deployed, Claude Code skips the claude.ai connectors and other servers the cloud host delivers through `--mcp-config`, apart from [a few exceptions](#exclusive-control-with-managed-mcp-json). A [self-hosted runner](/docs/en/self-hosted-environments-configuration#mcp-servers) is one such host. Nothing in the session tells the user which servers Claude Code skipped. Claude Code names them in a warning on its stderr, which a self-hosted runner records at the `debug` log level.

The `--strict-mcp-config` flag asks to replace the managed set. If a user passes it while such a file is deployed, Claude Code exits at startup on a workstation and in a cloud session alike.

### How allowlists and denylists apply to the managed set

To keep a `managed-mcp.json` server from loading, add a matching `deniedMcpServers` entry in managed or user settings. Servers in the file need an `allowedMcpServers` entry only if they use [`${VAR}` expansion](/docs/en/mcp#environment-variable-expansion-in-mcp-json) outside `env`.

Before users upgrade from v2.1.304 or earlier, find the `managed-mcp.json` servers that your `allowedMcpServers` list blocks. Add those servers to the `deniedMcpServers` list in managed settings, or deploy a separate `managed-mcp.json` file per user group. Otherwise these servers load without notice:

* **From v2.1.259**: servers with no `${VAR}` expansion
* **From v2.1.305**: servers with expansion only in `env`
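
For example, suppose your allowlist was what kept the `sentry` and `company-internal` servers from the [sample file](#deploy-managed-mcp-json) away from one group of users. A managed settings sketch like this one, assuming those servers keep the URL and command shown there, would block them through the denylist instead:

```json theme={null}
{
  "deniedMcpServers": [
    { "serverUrl": "https://mcp.sentry.dev/*" },
    {
      "serverCommand": [
        "/usr/local/bin/company-mcp-server",
        "--config",
        "/etc/company/mcp-config.json"
      ]
    }
  ]
}
```

The `serverCommand` entry [matches exactly](#how-servercommand-entries-match), so update it whenever you change the command or arguments in `managed-mcp.json`.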

### Validate the configuration

To confirm the file is in effect, run two checks on a managed machine:

1. `claude mcp list` shows only the servers in `managed-mcp.json`, plus any you provide through `managedMcpServers`. Two other results mean something is wrong:
   * If a user's own servers still appear, Claude Code isn't reading the file, so check its path and the permissions on its parent directories.
   * If the file's servers don't appear and the `MCP config diagnostics` section lists errors for the enterprise config, fix those errors, then have the user restart Claude Code.
2. `claude mcp add --transport http test https://example.com/mcp` fails with `Cannot add MCP server: enterprise MCP configuration is active and has exclusive control over MCP servers`. The URL doesn't need to be a real server, since the policy check rejects the command before anything is contacted.

### Disable MCP entirely

Deploy a `managed-mcp.json` containing an empty server map to block every MCP server except the ones that [load under exclusive control](#exclusive-control-with-managed-mcp-json):

```json theme={null}
{
  "mcpServers": {}
}
```

`claude mcp add` fails with the enterprise-policy error above. Servers users had previously configured in Claude Code stop loading by each user's next session. Servers you provide through `managedMcpServers`, and anything else you allow alongside the managed set, [still load](#exclusive-control-with-managed-mcp-json) under an empty map, so leave those keys unset if you want those servers off too.

In local Code tab sessions, the servers that users add to Claude Desktop also still load. To block them there, set `allowedMcpServers` to `[]` and `allowManagedMcpServersOnly` to `true` [where Claude Desktop reads your lists](#local-servers-in-claude-desktop), and don't set `desktopMcpServersListScope` to `"off"`.
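
A minimal sketch of those two settings, assuming the source Claude Desktop reads accepts them in the same JSON form as other managed settings:

```json theme={null}
{
  "allowedMcpServers": [],
  "allowManagedMcpServersOnly": true
}
```

The empty array allows nothing beyond the [servers that skip the allowlist check](#servers-that-skip-the-allowlist-check), and `allowManagedMcpServersOnly` stops users from broadening the list in their own settings.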

### Allow claude.ai connectors alongside the managed set

By default, deploying `managed-mcp.json` suppresses the [claude.ai connectors](/docs/en/mcp#use-mcp-servers-from-claude-ai) Claude Code fetches itself, including connectors an administrator configured for the organization in the claude.ai admin console. To load those connectors alongside the servers in `managed-mcp.json`, set `"allowAllClaudeAiMcps": true` in a [managed settings source](/docs/en/admin-setup#decide-how-settings-reach-devices).

With the setting enabled, Claude Code loads the same claude.ai connectors it would load if `managed-mcp.json` weren't deployed. [Allowlists and denylists](#policy-based-control-with-allowlists-and-denylists) still apply to those connectors, so you can block specific ones with `deniedMcpServers`. The setting affects only the claude.ai connectors Claude Code fetches itself; plugin-provided servers stay suppressed.
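
This managed settings sketch loads the claude.ai connectors but blocks one of them. It assumes the Slack connector is listed under the exact display name `claude.ai Slack`:

```json theme={null}
{
  "allowAllClaudeAiMcps": true,
  "deniedMcpServers": [
    { "serverName": "claude.ai Slack" }
  ]
}
```

A display name can change, so see [How `serverName` entries match](#how-servername-entries-match) before you rely on an entry like this one.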

Cloud sessions and the desktop app's local and SSH sessions receive connectors another way, described in [How connectors reach Claude Code](/docs/en/mcp#how-connectors-reach-claude-code). A `managed-mcp.json` on the host that runs a cloud session, such as a [self-hosted runner host](/docs/en/self-hosted-environments-configuration#mcp-servers), suppresses that session's connectors whether or not you set `allowAllClaudeAiMcps`. No `managed-mcp.json` reaches the connectors the desktop app delivers to its local and SSH sessions.

Claude Code reads `allowAllClaudeAiMcps` only from admin-controlled policy tiers: server-managed settings, an MDM-deployed plist or HKLM registry key, or a system `managed-settings.json` file. Placing it in user or project settings has no effect, so users cannot re-enable connectors that exclusive control suppressed.

### Allow Claude in Chrome alongside the managed set

By default, when you deploy `managed-mcp.json`, Claude Code blocks the built-in [Claude in Chrome](/docs/en/chrome) server in terminal sessions. Users don't get the [extension install prompt](/docs/en/chrome#install-the-extension-when-claude-asks), and a session where the user [turned on Chrome by default](/docs/en/chrome#enable-chrome-by-default) starts without it and prints no warning. If a user who could otherwise run Claude in Chrome starts `claude --chrome`, Claude Code exits at startup with an error that names the `allowClaudeInChromeWithManagedMcp` setting.

To let users run Claude in Chrome alongside the managed set, set `"allowClaudeInChromeWithManagedMcp": true` in the device's own managed settings. Put it in an MDM-deployed plist, an HKLM registry key, or a system `managed-settings.json` file, whichever of those Claude Code [selects](/docs/en/managed-settings#precedence-within-the-managed-tier) on that device. Requires Claude Code v2.1.282 or later. Claude Code reads the setting only from those device sources, even when [server-managed settings](/docs/en/server-managed-settings) deliver the rest of your policy. A [`deniedMcpServers`](#policy-based-control-with-allowlists-and-denylists) entry for `claude-in-chrome` still blocks the server with the setting on.
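
A minimal sketch, assuming the system `managed-settings.json` file is the source Claude Code selects on the device:

```json theme={null}
{
  "allowClaudeInChromeWithManagedMcp": true
}
```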

## Provide servers through managed settings

To give every user a set of remote MCP servers without taking exclusive control of MCP, list them under `managedMcpServers` in a [managed settings source](/docs/en/admin-setup#decide-how-settings-reach-devices): server-managed settings, a [Claude apps gateway](/docs/en/claude-apps-gateway-config#what-goes-in-cli) policy, an MDM profile or registry policy, or `managed-settings.json`. Users keep the servers they add themselves and receive yours in addition. Requires Claude Code v2.1.259 or later. Earlier clients ignore the key.

The value is an object keyed by server name. Each entry has the same shape as an HTTP or SSE server in a project [`.mcp.json`](/docs/en/mcp#project-scope) file, including the optional `headers` and `oauth` members described in [Authenticate with remote MCP servers](/docs/en/mcp#authenticate-with-remote-mcp-servers). This example provides a search server that each user signs in to with OAuth, and a records server that sends a header your organization issues:

```json theme={null}
{
  "managedMcpServers": {
    "search": {
      "type": "http",
      "url": "https://search.example.com/mcp"
    },
    "records": {
      "type": "http",
      "url": "https://records.example.com/mcp",
      "headers": {
        "X-Records-Key": "key-issued-for-all-claude-code-users"
      }
    }
  }
}
```

Anyone who can read the managed settings on a machine, including the user, can read a header value you set here. Use a credential issued for that whole audience, or leave `headers` out and let each user sign in with OAuth.

### What an entry can contain

Claude Code loads an entry only when it passes every check below. It drops an entry that fails one, records a notice you can read with `/status`, and still loads the other entries:

* `type` is `http` or `sse`. As in `.mcp.json`, `streamable-http` is accepted as an alias for `http`.
* `url` is an `https://` URL. Claude Code refuses a plain `http://` URL, including one that points at `localhost`.
* The entry has no `command`, `args`, `env`, or `headersHelper` member.
* No value contains a `${VAR}` reference. Claude Code doesn't expand environment variables in these entries, so write literal values.
* The server name contains only letters, numbers, hyphens, and underscores, and no key or value contains control or invisible formatting characters.
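
To illustrate those checks, this sketch mixes one valid entry with three that each fail. The `hypothetical-*` names, the `localhost` URL, and `HYPOTHETICAL_TOKEN` are placeholders for illustration only:

```json theme={null}
{
  "managedMcpServers": {
    "search": {
      "type": "streamable-http",
      "url": "https://search.example.com/mcp"
    },
    "hypothetical-plain-http": {
      "type": "http",
      "url": "http://localhost:8080/mcp"
    },
    "hypothetical-env-header": {
      "type": "http",
      "url": "https://records.example.com/mcp",
      "headers": {
        "X-Records-Key": "${HYPOTHETICAL_TOKEN}"
      }
    },
    "hypothetical-stdio": {
      "type": "stdio",
      "command": "/usr/local/bin/company-mcp-server"
    }
  }
}
```

By the rules above, only `search` should load. The other three fail on a plain `http://` URL, a `${VAR}` reference, and a `stdio` type with a `command` member, in that order.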

Claude Desktop has a managed setting with the same name whose value is an array of a different entry shape, so don't copy one into the other. Claude Code doesn't accept the array form and records a notice instead of loading it.

A Claude apps gateway runs the same checks when it boots; see [MCP servers in a policy](/docs/en/claude-apps-gateway-config#mcp-servers-in-a-policy).

### How provided servers load

These rules decide what loads when a provided server overlaps with another server definition or with another setting on this page:

* A provided server takes precedence over a server with the same name in local, project, or user scope, and over a plugin server or claude.ai connector that points at the same URL.
* If you also deploy `managed-mcp.json`, Claude Code loads its servers and the provided servers together, and the file's entry takes precedence when both define a name.
* Provided servers keep loading when [`strictPluginOnlyCustomization`](/docs/en/settings-reference#strictpluginonlycustomization) locks the `mcp` surface.
* To block a provided server, add a matching `deniedMcpServers` entry in managed or user settings. Provided servers skip the `allowedMcpServers` check.
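
For example, a settings sketch like this one would block the `records` server from the [sample `managedMcpServers` value](#provide-servers-through-managed-settings), assuming it still points at `https://records.example.com/mcp`:

```json theme={null}
{
  "deniedMcpServers": [
    { "serverUrl": "https://records.example.com/*" }
  ]
}
```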

When you haven't also deployed `managed-mcp.json`, the per-run flags keep their meaning:

* A server a user passes with `--mcp-config` under the same name replaces the provided one for that run and is checked against `allowedMcpServers`.
* `--strict-mcp-config` leaves provided servers out along with every other configured server.

With `managed-mcp.json` deployed, both flags behave as [Exclusive control with managed-mcp.json](#exclusive-control-with-managed-mcp-json) describes.

### What users can see and change

Users can't edit or remove a provided server:

* `claude mcp remove` reports that the server is provided by the organization.
* When you haven't also deployed `managed-mcp.json`, an entry a user adds under the same name is saved but not used while yours is present.
* Users can still turn a provided server off for themselves in [`/mcp`](/docs/en/mcp#disable-a-server-without-removing-it), which lists provided servers under **Managed MCPs**.

`claude mcp get` and `/mcp` show a provided server's URL as its host only, for example `https://mcp.example.com/…`, and `claude mcp get` shows its header names without their values.

### Where `managedMcpServers` applies

To provide servers to your users, you must put the `managedMcpServers` setting in an [admin source](/docs/en/managed-settings#how-claude-code-combines-managed-sources), such as server-managed settings or a managed settings file. If users don't get the servers you provide, start by checking these causes:

* **You set `managedMcpServers` somewhere users can edit**: Claude Code ignores it in user, project, and local settings files and in the per-user Windows registry (HKCU).
* **You use more than one admin source**: by default, Claude Code takes servers from one of them, [chosen by rank](/docs/en/managed-settings#how-claude-code-combines-managed-sources). To provide the servers from every admin source, [merge the sources](/docs/en/managed-settings#compose-every-managed-source).
* **Users work in the Claude Desktop app**: Claude Code doesn't read `managedMcpServers` in Cowork sessions, or in the Code tab on a [third-party deployment](https://claude.com/docs/third-party/claude-desktop/overview).

### When provided servers connect

When `managedMcpServers` arrives through server-managed settings, its timing follows [Fetch and caching behavior](/docs/en/server-managed-settings#fetch-and-caching-behavior):

* On a machine with cached settings, Claude Code withholds the cached copy of this key until the server confirms the settings for the session, and waits for that confirmation before it loads MCP servers. If the confirmation fails, the session continues without the provided servers and `/status` says they are withheld.
* On a machine's first launch, with nothing cached yet, an interactive session that starts before the settings arrive connects the provided servers as soon as they do, and a `claude -p` run that has already started can finish without them.

With [gateway sign-in](/docs/en/claude-apps-gateway-config#precedence-with-other-managed-sources), Claude Code loads the policy before the session starts, so neither case delays or skips the provided servers.

Interactive sessions that are already running apply your edits to the key:

* **Add a server**: Claude Code connects it when the updated settings arrive, without a restart.
* **Change a server's entry**: those sessions reconnect to it with the new definition.
* **Remove a server**: a running interactive session disconnects it once it reads the changed settings. A non-interactive (`-p`) run keeps it until it ends.

## Policy-based control with allowlists and denylists

The `allowedMcpServers` and `deniedMcpServers` lists filter which configured servers can load. [Some servers skip the allowlist](#servers-that-skip-the-allowlist-check). Both lists also filter servers a user passes with the [`--mcp-config`](/docs/en/cli-reference#cli-flags) flag, other than in-process `type: "sdk"` entries. The `--strict-mcp-config` flag doesn't bypass either list.

To make the allowlist authoritative, set `allowedMcpServers` and `allowManagedMcpServersOnly: true` together in a [managed settings source](/docs/en/admin-setup#decide-how-settings-reach-devices). If you leave the `allowManagedMcpServersOnly` setting off, users can broaden your allowlist from any settings file, including `~/.claude/settings.json`. See [Restrict the allowlist to managed settings only](#restrict-the-allowlist-to-managed-settings-only).

> [!NOTE]
>
> Setting the `allowManagedPermissionRulesOnly` key, which governs [permission rules](/docs/en/permissions#managed-settings), doesn't enforce the MCP allowlist.

### Match servers by URL, command, or name

`allowedMcpServers` and `deniedMcpServers` are lists of entries. Each entry is an object with a single key that identifies servers by their URL, their command, or their name:

| Key | Matches | Use for |
| :- | :- | :- |
| `serverUrl` | A remote server URL, exact or with `*` wildcards | HTTP and SSE servers |
| `serverCommand` | The exact command and arguments that start a stdio server | Stdio servers |
| `serverName` | The user-assigned label. Exact match only; wildcards are not expanded | Either type, but see [How `serverName` entries match](#how-servername-entries-match) |
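
This sketch shows one entry of each kind in a denylist, where a server that matches any one entry is blocked. The values are illustrative, not recommended blocks:

```json theme={null}
{
  "deniedMcpServers": [
    { "serverUrl": "https://staging.example.com/*" },
    { "serverCommand": ["node", "server.js"] },
    { "serverName": "github" }
  ]
}
```

Mixing keys in an allowlist works differently, because a `serverName` match doesn't always count there. See [How a server is evaluated](#how-a-server-is-evaluated).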

Leaving `allowedMcpServers` unset is different from setting it to an empty array:

| Setting | Unset (default) | Empty array `[]` | Populated |
| :- | :- | :- | :- |
| `allowedMcpServers` | No servers blocked | No servers allowed, apart from [those that skip the allowlist check](#servers-that-skip-the-allowlist-check) | Only matching servers allowed, apart from [those that skip the allowlist check](#servers-that-skip-the-allowlist-check) |
| `deniedMcpServers` | No servers blocked | No servers blocked | Matching servers blocked |

See [Invalid entries in managed settings](/docs/en/managed-settings#invalid-entries-in-managed-settings) for what happens when an entry fails schema validation.

#### How `serverName` entries match

A `serverName` entry matches the user-assigned label exactly, with no wildcards.

> [!WARNING]
>
> A `serverName` entry, in either list, is not a security control. A user can name any server `github`. For claude.ai connectors, the entry matches the display name, which can change. To limit which servers can run, use `serverCommand` and `serverUrl` entries in a [managed allowlist](#restrict-the-allowlist-to-managed-settings-only).

The `serverName` validation differs between the two lists:

* In `deniedMcpServers`, `serverName` accepts any non-empty string without leading or trailing whitespace, so you can block [claude.ai connectors](/docs/en/mcp#use-mcp-servers-from-claude-ai) by their display name. For example, `{ "serverName": "claude.ai Slack" }` blocks the Slack connector listed under that exact name.
* In `allowedMcpServers`, `serverName` is limited to letters, numbers, hyphens, and underscores. Use `serverUrl` to allowlist a claude.ai connector Claude Code fetches itself; for connectors a cloud host delivers to self-hosted sessions, use the entries listed under [Connector traffic leaves your network](/docs/en/self-hosted-environments-deploy#connector-traffic-leaves-your-network) instead.

To turn off all the claude.ai connectors Claude Code fetches itself, see [`disableClaudeAiConnectors`](/docs/en/mcp#disable-claude-ai-connectors).

#### How `serverCommand` entries match

A `serverCommand` entry holds the command and its arguments as one array, as in `{ "serverCommand": ["npx", "-y", "@modelcontextprotocol/server-filesystem", "."] }`. Claude Code compares that array with the command and arguments in the server's configuration:

* **Commands match exactly.** Every argument, in order. The entry `["npx", "-y", "@modelcontextprotocol/server-filesystem", "."]` doesn't match either of these commands:
  * `["npx", "@modelcontextprotocol/server-filesystem", "."]`, which drops `-y`
  * `["npx", "-y", "@modelcontextprotocol/server-filesystem", ".", "--flag"]`, which adds an argument
* **The `env` block isn't compared.** `["node", "server.js"]` matches a server that runs that command with any `env` values. Some environment variables change what `node` loads at startup. To set the `env` values yourself, define the server in [`managed-mcp.json`](#exclusive-control-with-managed-mcp-json).
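
A minimal `managed-mcp.json` sketch that defines the command and its `env` values together. The server name, script path, and `NODE_ENV` value are hypothetical placeholders:

```json theme={null}
{
  "mcpServers": {
    "hypothetical-node-server": {
      "type": "stdio",
      "command": "node",
      "args": ["/opt/hypothetical/server.js"],
      "env": {
        "NODE_ENV": "production"
      }
    }
  }
}
```

Deploying this file also takes exclusive control, so the servers users configure in `.mcp.json` and `~/.claude.json` stop loading.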

A `serverCommand` entry in `deniedMcpServers` blocks only the exact command it lists, so the same server still loads with a different command. To limit which servers can run, add each local server you allow to `allowedMcpServers` by command and each remote one by URL, then [restrict the allowlist to managed settings](#restrict-the-allowlist-to-managed-settings-only).
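
A minimal managed settings sketch of that approach, assuming the filesystem server and the GitHub server are the only two you approve:

```json theme={null}
{
  "allowManagedMcpServersOnly": true,
  "allowedMcpServers": [
    { "serverCommand": ["npx", "-y", "@modelcontextprotocol/server-filesystem", "."] },
    { "serverUrl": "https://api.githubcopilot.com/mcp/*" }
  ]
}
```

With this list, a changed command no longer gets a server through: a variant such as one that drops `-y` matches no entry and is blocked.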

Some servers [skip the allowlist check](#servers-that-skip-the-allowlist-check). The allowlist also doesn't filter claude.ai connectors in the desktop app's local and SSH sessions. In cloud sessions, a connector can have a different URL that your `serverUrl` entry doesn't match. See [How connectors reach Claude Code](/docs/en/mcp#how-connectors-reach-claude-code).

#### How `serverUrl` entries match

URLs support `*` wildcards, including `*` as the whole scheme. Hostname matching is case-insensitive and ignores a trailing FQDN dot, so `https://Mcp.Example.com/*` matches `https://mcp.example.com/api`. Paths stay case-sensitive. If you give no port, how you write the hostname decides whether the pattern matches only the scheme's default port or every port:

* **Hostname written out in full**: the default port only, 443 for `https` and 80 for `http`
* **Hostname with a `*` in it**: every port

The table shows what common patterns allow:

| Pattern | Allows |
| :- | :- |
| `https://mcp.example.com/*` | All paths on a specific domain, on port 443 only |
| `https://mcp.example.com` | Also all paths on that domain, on port 443 only. A pattern with no path matches any path |
| `https://mcp.example.com:8443/*` | All paths on that domain, on port 8443 only |
| `https://mcp.example.com:*/*` | All paths on that domain, on any port, 443 included |
| `https://*.example.com/*` | Any subdomain of `example.com`, on any port |
| `http://localhost:*/*` | Any port on localhost |
| `*://mcp.example.com/*` | Any scheme to a specific domain, each scheme on its default port only |

Entries in `deniedMcpServers` match ports the same way, so choose an entry for `staging.example.com` by the ports and schemes you need to block:

* `https://staging.example.com/*`: blocks `https` servers on that host on port 443 only, so it doesn't block a server at `https://staging.example.com:8443/api`
* `https://staging.example.com:*/*`: blocks `https` servers on that host on every port
* `*://staging.example.com:*/*`: blocks that host over any scheme and on any port
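
This sketch combines an allow pattern and a deny pattern, assuming no other settings scope adds entries to either list:

```json theme={null}
{
  "allowedMcpServers": [
    { "serverUrl": "https://*.example.com/*" }
  ],
  "deniedMcpServers": [
    { "serverUrl": "*://staging.example.com:*/*" }
  ]
}
```

By the matching rules above:

* `https://mcp.example.com:8443/api` is allowed, because a hostname with a `*` in it matches every port
* `https://staging.example.com:8443/api` is blocked, because it matches the deny entry even though it also matches the allow entry
* `http://mcp.example.com/api` is blocked, because the allow entry covers only `https`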

#### Environment variables in `serverCommand` and `serverUrl` entries

`serverCommand` and `serverUrl` values expand before matching. Both the policy entry and the server's configured value go through [`${VAR}` and `${VAR:-default}` expansion](/docs/en/mcp#environment-variable-expansion-in-mcp-json). An entry written as `["${HOME}/bin/server"]` matches a `.mcp.json` server that uses either the same reference or the expanded path.

The two sides read different environments:

* **The server's configured value**: expands from the live process environment, like the rest of `.mcp.json`
* **A policy entry**: expands from a pinned environment, so a variable set by a project or user settings file can't change what an allowlist entry means

Because a policy entry still depends on the launching shell's value for any variable it references, use literal URLs and commands for entries you rely on for enforcement.

On Windows, reference an environment variable that is set there, such as `${USERPROFILE}` instead of `${HOME}`.

The two lists expand differently:

| Entry list | Expands from | Expansion that would change a URL entry's scheme, host, or path scope |
| :- | :- | :- |
| `allowedMcpServers` | The environment Claude Code started with, plus `env` values from managed settings | Claude Code ignores the entry |
| `deniedMcpServers` | The same sources. A variable with no startup value and no `:-default` also takes its value from settings files outside the repository, such as user or managed settings, which can only widen what the entry matches | The entry still matches |

The pinned environment and the rules in this table require Claude Code v2.1.219 or later.
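
This allowlist sketch contrasts an entry that expands with one that is literal. It assumes both commands take no arguments:

```json theme={null}
{
  "allowedMcpServers": [
    { "serverCommand": ["${HOME}/bin/server"] },
    { "serverCommand": ["/usr/local/bin/company-mcp-server"] }
  ]
}
```

The first entry follows whatever `HOME` held when Claude Code started, so the path it allows depends on the launching shell. The second entry allows the same path for every user, which makes it the better fit for enforcement.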

### How a server is evaluated

Before loading a server, including one from `managed-mcp.json`, Claude Code runs the three checks below in order. It runs them again when a user reconnects a server or turns a disabled one back on in `/mcp`. For the desktop app's connectors, see [How connectors reach Claude Code](/docs/en/mcp#how-connectors-reach-claude-code). Other in-process `type: "sdk"` servers registered by the app that started the session skip all three checks.

1. **Merge the lists.** Allowlist entries from every settings scope combine. If you set `allowManagedMcpServersOnly` to `true` in managed settings, allowlists outside managed settings don't count. If you use more than one managed source, see [Keys read from every admin source](/docs/en/managed-settings#keys-read-from-every-admin-source) for which sources supply the managed allowlist and denylist.
2. **Check the denylist.** A server that matches a `deniedMcpServers` entry in managed settings, user settings, or the `--settings` flag is blocked. It stays blocked even if it's on the allowlist.
3. **Check the allowlist.** [Some servers skip this check](#servers-that-skip-the-allowlist-check). If an `allowedMcpServers` list is set, what the server must match depends on its type, shown in the table below.

| Server type | Allowed when it matches |
| :- | :- |
| Remote (HTTP or SSE) | A `serverUrl` entry. A `serverName` match counts only when the allowlist contains no `serverUrl` entries |
| Stdio | A `serverCommand` entry. A `serverName` match counts only when the allowlist contains no `serverCommand` entries |
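
The denylist and allowlist checks can be sketched as follows, assuming the lists are already merged. This is a model for reasoning about your lists, not Claude Code's implementation. The helper names and the server dictionary shape (`name`, `url`, `command`) are hypothetical, and `fnmatchcase` stands in for the real URL matching, so details such as port handling differ.

```python
from fnmatch import fnmatchcase


def matches(entry, server):
    """Hypothetical helper: does one list entry match this server?"""
    if "serverName" in entry:
        return entry["serverName"] == server["name"]
    if "serverCommand" in entry:
        return entry["serverCommand"] == server.get("command")  # exact match
    # Assumption: shell-style globbing approximates serverUrl matching.
    return "url" in server and fnmatchcase(server["url"], entry["serverUrl"])


def is_allowed(server, allowed, denied):
    """Hypothetical helper: pass allowed=None when no allowlist is set."""
    if any(matches(entry, server) for entry in denied):
        return False  # The denylist wins even over an allowlist match.
    if allowed is None:
        return True
    strict_key = "serverUrl" if "url" in server else "serverCommand"
    strict = [entry for entry in allowed if strict_key in entry]
    # Names count only when no stricter entry exists for this server type.
    candidates = strict or [entry for entry in allowed if "serverName" in entry]
    return any(matches(entry, server) for entry in candidates)


allowed = [
    {"serverName": "github"},
    {"serverCommand": ["python", "/usr/local/bin/approved-server.py"]},
]
remote_github = {"name": "github", "url": "https://mcp.example.com/api"}
stdio_github = {"name": "github", "command": ["node", "server.js"]}

print(is_allowed(remote_github, allowed, []))  # True: no serverUrl entries, so the name counts
print(is_allowed(stdio_github, allowed, []))   # False: a serverCommand entry exists
```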

#### Servers that skip the allowlist check

In addition to in-process `type: "sdk"` servers, the servers that skip the allowlist check include these groups:

* The organization's own servers: every `managedMcpServers` entry, and any `managed-mcp.json` entry whose values use no `${VAR}` expansion outside `env`.
* Some built-in servers, such as the `ide` server Claude Code connects to in a running VS Code or JetBrains IDE, and Claude in Chrome in terminal sessions.
* A [Claude Tag](/docs/en/claude-tag) session's Slack tools: the servers it uses to read the thread and post its replies load without an allowlist entry.
* On a self-hosted runner, the `claude-code-remote` server, which loads with [only its repository tools](/docs/en/self-hosted-environments-configuration#turn-off-built-in-session-tools) when no entry matches it.
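
To find the `managed-mcp.json` entries that don't qualify for this exemption, you can scan each entry for `${VAR}` references outside `env`. This is a minimal sketch, assuming servers sit under a top-level `mcpServers` key. The helper, server names, paths, and variables are hypothetical.

```python
import json
import re

# Matches ${VAR} and ${VAR:-default}.
VAR = re.compile(r"\$\{\w+(?::-[^}]*)?\}")


def needs_allowlist_entry(entry):
    """Hypothetical helper: True if a value outside `env` uses ${VAR} expansion."""
    outside_env = {key: value for key, value in entry.items() if key != "env"}
    return VAR.search(json.dumps(outside_env)) is not None


# Hypothetical managed-mcp.json contents (assumed mcpServers layout).
managed_mcp = {
    "mcpServers": {
        "hypothetical-fixed": {
            "command": "python",
            "args": ["/usr/local/bin/approved-server.py"],
            "env": {"API_TOKEN": "${API_TOKEN}"},  # expansion inside env is exempt
        },
        "hypothetical-per-user": {
            "command": "python",
            "args": ["${HOME}/tools/server.py"],  # expansion outside env
        },
    }
}

checked = [
    name
    for name, entry in managed_mcp["mcpServers"].items()
    if needs_allowlist_entry(entry)
]
print(checked)  # ['hypothetical-per-user']
```

If you set an allowlist, each server the scan reports needs a matching entry, or you can move its variable references into `env`.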

On v2.1.337 or later, the `claude-artifacts` server that Claude uses to publish [artifacts](/docs/en/artifacts) can also load without an allowlist entry. If you add that server to the denylist, Claude might still publish with the built-in [`Artifact` tool](/docs/en/tools-reference). To stop Claude from publishing artifacts, [turn them off for your organization](/docs/en/artifacts#enable-or-disable-artifacts).

For the versions that changed which `managed-mcp.json` servers are checked, and how to keep one from loading, see [How allowlists and denylists apply to the managed set](#how-allowlists-and-denylists-apply-to-the-managed-set).

### Example configuration

The configuration below combines an allowlist and a denylist. The highlighted lines change how the other entries are evaluated, and the callouts after the block explain each one:

```json {3,5,11} theme={null}
{
  "allowedMcpServers": [
    { "serverUrl": "https://api.githubcopilot.com/*" },
    { "serverUrl": "https://mcp.sentry.dev/*" },
    { "serverCommand": ["npx", "-y", "@modelcontextprotocol/server-filesystem", "."] },
    { "serverCommand": ["python", "/usr/local/bin/approved-server.py"] },
    { "serverUrl": "https://mcp.example.com/*" },
    { "serverUrl": "https://*.internal.example.com/*" }
  ],
  "deniedMcpServers": [
    { "serverName": "dangerous-server" },
    { "serverCommand": ["python", "/usr/local/bin/unapproved-server.py"] },
    { "serverUrl": "https://*.untrusted.example.com/*" }
  ]
}
```

* **Line 3**: the first `serverUrl` entry. Once one exists, every remote server must match a URL pattern, so a user can't get an unlisted remote server through by giving it an allowed name.
* **Line 5**: the first `serverCommand` entry. It has the same effect for stdio servers: every local server must match a listed command exactly.
* **Line 11**: a `serverName` entry in the denylist. With the entry in managed settings, a server named `dangerous-server` is blocked on its name alone.

A `serverName` entry in this allowlist would never match anything, since both transport types already have stricter entries.
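
Before you deploy an allowlist, a short check can tell you which server types its `serverName` entries can still match. This is a minimal sketch of that rule. The helper name and the `remote` and `stdio` labels are hypothetical.

```python
def types_matched_by_name(allowed):
    """Hypothetical helper: server types for which serverName entries still count."""
    keys = {key for entry in allowed for key in entry}
    types = []
    if "serverUrl" not in keys:
        types.append("remote")  # no URL entries, so names count for HTTP and SSE
    if "serverCommand" not in keys:
        types.append("stdio")  # no command entries, so names count for stdio
    return types


allowed = [
    {"serverUrl": "https://mcp.example.com/*"},
    {"serverCommand": ["python", "/usr/local/bin/approved-server.py"]},
    {"serverName": "github"},
]
print(types_matched_by_name(allowed))  # []
```

An empty result means any `serverName` entry in that allowlist has no effect, so you can remove it or replace it with a URL or command entry.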

The accordions below walk through how a server is evaluated against other allowlist and denylist combinations.

> [accordion] URL-only allowlist
>
> ```json theme={null}
> {
>   "allowedMcpServers": [
>     { "serverUrl": "https://mcp.example.com/*" },
>     { "serverUrl": "https://*.internal.example.com/*" }
>   ]
> }
> ```
>
> | Server | Result |
> | :- | :- |
> | HTTP server at `https://mcp.example.com/api` | Allowed: matches URL pattern |
> | HTTP server at `https://api.internal.example.com/mcp` | Allowed: matches wildcard subdomain |
> | HTTP server at `https://external.example.com/mcp` | Blocked: doesn't match any URL pattern |
> | Stdio server with any command | Blocked: no name or command entries to match |

> [accordion] Command-only allowlist
>
> ```json theme={null}
> {
>   "allowedMcpServers": [
>     { "serverCommand": ["npx", "-y", "@modelcontextprotocol/server-filesystem", "."] }
>   ]
> }
> ```
>
> | Server | Result |
> | :- | :- |
> | Stdio server with `["npx", "-y", "@modelcontextprotocol/server-filesystem", "."]` | Allowed: matches command |
> | Stdio server with `["node", "server.js"]` | Blocked: doesn't match command |
> | HTTP server named `my-api` | Blocked: no name or URL entries to match |

> [accordion] Mixed name and command allowlist
>
> ```json theme={null}
> {
>   "allowedMcpServers": [
>     { "serverName": "github" },
>     { "serverCommand": ["npx", "-y", "@modelcontextprotocol/server-filesystem", "."] }
>   ]
> }
> ```
>
> | Server | Result |
> | :- | :- |
> | Stdio server named `local-tool` with `["npx", "-y", "@modelcontextprotocol/server-filesystem", "."]` | Allowed: matches command |
> | Stdio server named `local-tool` with `["node", "server.js"]` | Blocked: command entries exist and none match |
> | Stdio server named `github` with `["node", "server.js"]` | Blocked: stdio servers must match commands when command entries exist |
> | HTTP server named `github` | Allowed: matches name |
> | HTTP server named `other-api` | Blocked: name doesn't match |

> [accordion] Name-only allowlist
>
> ```json theme={null}
> {
>   "allowedMcpServers": [
>     { "serverName": "github" },
>     { "serverName": "internal-tool" }
>   ]
> }
> ```
>
> | Server | Result |
> | :- | :- |
> | Stdio server named `github` with any command | Allowed: matches name, and no command entries exist |
> | Stdio server named `internal-tool` with any command | Allowed: matches name, and no command entries exist |
> | HTTP server named `github` | Allowed: matches name |
> | Any server named `other` | Blocked: name doesn't match |

> [accordion] Allowlist with denylist override
>
> ```json theme={null}
> {
>   "allowedMcpServers": [
>     { "serverUrl": "https://*.example.com/*" }
>   ],
>   "deniedMcpServers": [
>     { "serverUrl": "https://staging.example.com/*" }
>   ]
> }
> ```
>
> | Server | Result |
> | :- | :- |
> | HTTP server at `https://mcp.example.com/api` | Allowed: matches allowlist URL pattern, no denylist match |
> | HTTP server at `https://staging.example.com/api` | Blocked: matches both, but the denylist takes precedence |
> | HTTP server at `https://staging.example.com:8443/api` | Allowed: matches allowlist URL pattern, [no denylist match on this port](#how-serverurl-entries-match) |
> | HTTP server at `https://other.com/mcp` | Blocked: doesn't match the allowlist |

### Restrict the allowlist to managed settings only

To make the managed allowlist the only one that applies, set `allowManagedMcpServersOnly` to `true` in the managed settings file:

```json theme={null}
{
  "allowManagedMcpServersOnly": true,
  "allowedMcpServers": [
    { "serverUrl": "https://api.githubcopilot.com/*" },
    { "serverUrl": "https://*.internal.example.com/*" }
  ]
}
```

Users can still block servers with `deniedMcpServers` entries in their user settings.
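
The sketch below shows the effect on the merged lists. It's a simplified model with only two scopes, managed and user, and it doesn't distinguish an unset allowlist from an empty one. The `merge_lists` helper and the user's entries are hypothetical.

```python
def merge_lists(managed, user):
    """Hypothetical helper: combine lists from managed and user settings only."""
    locked = managed.get("allowManagedMcpServersOnly") is True
    # When locked, the user's allowlist entries don't count.
    allow_sources = [managed] if locked else [managed, user]
    allowed = [e for s in allow_sources for e in s.get("allowedMcpServers", [])]
    # Denylist entries from both scopes apply either way.
    denied = [e for s in (managed, user) for e in s.get("deniedMcpServers", [])]
    return allowed, denied


managed = {
    "allowManagedMcpServersOnly": True,
    "allowedMcpServers": [{"serverUrl": "https://*.internal.example.com/*"}],
}
# Hypothetical user settings.
user = {
    "allowedMcpServers": [{"serverUrl": "https://personal.example.net/*"}],
    "deniedMcpServers": [{"serverName": "hypothetical-noisy-server"}],
}

allowed, denied = merge_lists(managed, user)
```

With the setting on, users can narrow the set of servers that load but can't widen it.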

### How managed lists apply to servers users add to Claude Desktop

By default, Claude Desktop checks your users' `claude_desktop_config.json` servers and desktop extensions against your managed `allowedMcpServers` and `deniedMcpServers` lists in local [Code tab](/docs/en/desktop) sessions, but not in Chat or Cowork. This check requires Claude Desktop v5.1231.0 or later.

To also check `claude_desktop_config.json` servers in Chat and Cowork, or to apply only the denylist in local Code tab sessions, set the [`desktopMcpServersListScope` setting](/docs/en/settings-reference#desktopmcpserverslistscope).

To make your lists cover these servers, do both of the following:

* To allow a server, [match it](#how-a-server-is-evaluated) with a `serverCommand` entry, or with a `serverName` entry if your allowlist has no `serverCommand` entries. To deny one, use either type of entry.
* Set your lists and [`allowManagedMcpServersOnly`](#restrict-the-allowlist-to-managed-settings-only) in the managed settings source that [ranks highest](/docs/en/managed-settings#how-claude-code-combines-managed-sources). Claude Desktop doesn't read them from a [`policyHelper`](/docs/en/settings-reference#policyhelper) or a gateway policy.
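
If you already have a `claude_desktop_config.json` that you've reviewed and approved, you can derive the `serverCommand` entries from it. This is a minimal sketch, assuming each server lists `command` and `args` under `mcpServers` and that an entry is the command followed by its arguments. The helper, server name, and path are hypothetical.

```python
import json


def command_entries(config):
    """Hypothetical helper: one serverCommand entry per stdio server."""
    return [
        # Assumption: the entry is the command followed by its args, in order.
        {"serverCommand": [server["command"], *server.get("args", [])]}
        for server in config["mcpServers"].values()
        if "command" in server
    ]


# Hypothetical approved claude_desktop_config.json contents.
desktop_config = {
    "mcpServers": {
        "hypothetical-notes": {
            "command": "python",
            "args": ["/usr/local/bin/hypothetical-notes.py"],
        }
    }
}

managed_settings = {
    "allowManagedMcpServersOnly": True,
    "allowedMcpServers": command_entries(desktop_config),
}
print(json.dumps(managed_settings, indent=2))
```

Because commands must match exactly, a user whose config uses a different path or argument order needs a separate entry.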

A session that starts before Claude Desktop fetches [server-managed](/docs/en/server-managed-settings) lists can load servers that those lists block.

## How restrictions appear to users

For what users see at startup when `managed-mcp.json` is deployed and the session also has `--mcp-config` servers, see [Exclusive control with managed-mcp.json](#exclusive-control-with-managed-mcp-json).

The following table shows what users see in other cases:

| Restriction | What the user sees |
| :- | :- |
| `managed-mcp.json` is present and the user runs `claude mcp add` | `Cannot add MCP server: enterprise MCP configuration is active and has exclusive control over MCP servers` |
| `managed-mcp.json` is present and a user who could otherwise run Claude in Chrome runs `claude --chrome` | Claude Code exits at startup with `Claude in Chrome is blocked by your organization's managed MCP configuration (managed-mcp.json). An administrator can allow it with allowClaudeInChromeWithManagedMcp in device policy.` |
| The server is on a denylist and the user runs `claude mcp add` | `Cannot add MCP server "<name>": server is explicitly blocked by enterprise policy` |
| The server isn't on the allowlist and the user runs `claude mcp add` | `Cannot add MCP server "<name>": not allowed by enterprise policy` |
| [`strictPluginOnlyCustomization`](/docs/en/settings-reference#strictpluginonlycustomization) is `true` or includes `mcp`, and the user runs `claude mcp add` | [`Cannot add MCP server: your organization's managed settings allow only MCP servers that plugins provide`](/docs/en/errors#cannot-add-mcp-server-when-managed-settings-allow-only-plugin-servers) |
| The **Allow local MCP servers** switch is off in the [Enterprise Admin Console](https://claude.com/docs/third-party/claude-desktop/admin-console-claude-code) and the user runs `claude mcp list` on Claude Code v2.1.335 or later | `Your organization blocks MCP servers that run on this computer unless your admin allows them.` |
| The user runs `claude mcp remove` on a server from `managedMcpServers` | `MCP server "<name>" is provided by your organization (managed settings) and cannot be removed locally.` |
| `managed-mcp.json` takes effect while a terminal session is open | A notice that begins `Your organization now manages MCP servers on this computer` |
| A previously configured server is blocked by policy when Claude Code starts | The server is missing from `/mcp` and `claude mcp list` |
| A server becomes blocked while a session is running, and the user selects **Reconnect** or turns it back on in `/mcp` | [`MCP server <name> is blocked by enterprise managed policy`](/docs/en/errors#mcp-server-is-blocked-by-enterprise-managed-policy) |

When a server silently disappears, the user gets no signal that policy is the reason, so tell affected users which servers are blocked when you roll out a new restriction.

## Monitor MCP usage

When you configure [OpenTelemetry export](/docs/en/monitoring-usage), Claude Code can record which MCP servers and tools users invoke. Set `OTEL_LOG_TOOL_DETAILS=1` to include MCP server and tool names in tool events and on the [cost and token counters](/docs/en/monitoring-usage#cost-counter), then aggregate them in your collector to see which servers your users actually connect to. See [Monitoring](/docs/en/monitoring-usage) to set up the exporter and for the full event schema.
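
The aggregation step might look like the sketch below, which counts cost counter data points and distinct users per server. It reads each data point's attributes as one JSON object per line, so flatten your collector's export into that shape first. The `mcp_server.name` attribute names the MCP server whose tool result the request consumed, and `user.email` is included when the user authenticated via OAuth.

```python
import json
from collections import Counter, defaultdict


def summarize(lines):
    """Hypothetical helper: per-server data point counts and distinct user counts."""
    points = Counter()
    users = defaultdict(set)
    for line in lines:
        attrs = json.loads(line)
        server = attrs.get("mcp_server.name")
        if server is None:
            continue  # absent when the request consumed no MCP tool result
        points[server] += 1
        email = attrs.get("user.email")  # included when authenticated via OAuth
        if email is not None:
            users[server].add(email)
    return {
        name: {"data_points": count, "users": len(users[name])}
        for name, count in points.most_common()
    }


# Hypothetical sample records, not real telemetry.
sample = [
    '{"user.email": "a@example.com", "mcp_server.name": "github"}',
    '{"user.email": "b@example.com", "mcp_server.name": "github"}',
    '{"user.email": "a@example.com", "mcp_server.name": "internal-tool"}',
    '{"user.email": "a@example.com"}',
]
report = summarize(sample)
```

Comparing a report like this with a draft allowlist shows which servers in active use the new policy would block.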

## Configuration summary

The following table summarizes the files and settings on this page, what each controls, and how to deliver it:

| Surface | What it controls | Where it lives | How to deliver |
| :- | :- | :- | :- |
| `managed-mcp.json` | Fixed server set, exclusive control | System path: `/Library/Application Support/ClaudeCode/`, `/etc/claude-code/`, or `C:\Program Files\ClaudeCode\` | MDM, GPO, fleet management, or any process with administrator privileges. Cannot be set through server-managed settings |
| `managedMcpServers` | Remote servers provided to every user alongside their own | Managed settings sources only; the setting has no effect elsewhere | A [managed settings source](/docs/en/admin-setup#decide-how-settings-reach-devices): server-managed settings, a gateway policy, `managed-settings.json`, MDM profile, or HKLM registry |
| `allowedMcpServers` | Allowlist of permitted servers | Any [settings scope](/docs/en/settings#where-settings-live); [How a server is evaluated](#how-a-server-is-evaluated) says how lists from several scopes and managed sources combine | For enforcement, a [managed settings source](/docs/en/admin-setup#decide-how-settings-reach-devices): server-managed settings, `managed-settings.json`, MDM profile, or registry |
| `deniedMcpServers` | Denylist of blocked servers | Any settings scope; [How a server is evaluated](#how-a-server-is-evaluated) says how lists from several scopes and managed sources combine | Same as `allowedMcpServers` |
| `allowManagedMcpServersOnly` | Locks the allowlist to managed sources only | Managed settings sources only; [Keys read from every admin source](/docs/en/managed-settings#keys-read-from-every-admin-source) says which managed sources can turn it on. The setting has no effect in other scopes | Same as `allowedMcpServers` |
| `desktopMcpServersListScope` | [Where the two lists apply](#local-servers-in-claude-desktop) to servers users add to Claude Desktop | Managed settings sources only; its [reference entry](/docs/en/settings-reference#desktopmcpserverslistscope) says which | Same as `allowedMcpServers` |
| `allowClaudeInChromeWithManagedMcp` | Lets the built-in Claude in Chrome server run alongside `managed-mcp.json` | Managed settings on the device only: an MDM profile, the HKLM registry, or `managed-settings.json`. Server-managed settings and user-writable sources have no effect | MDM, GPO, fleet management, or any process with administrator privileges |
| `allowAllClaudeAiMcps` | Loads the claude.ai connectors Claude Code fetches itself alongside `managed-mcp.json`. [A `managed-mcp.json` on the host that runs a cloud session still suppresses that session's connectors](#allow-claude-ai-connectors-alongside-the-managed-set) | Managed settings sources only; the setting has no effect elsewhere | Same as `allowedMcpServers` |

## Related resources

* [Decide what to enforce](/docs/en/admin-setup#decide-what-to-enforce): MCP restrictions alongside permission rules, sandboxing, and the other admin controls
* [Connect Claude Code to tools via MCP](/docs/en/mcp): the full MCP reference, including transports, scopes, and authentication
* [Settings](/docs/en/settings): the settings hierarchy and how managed settings take precedence
* [Server-managed settings](/docs/en/server-managed-settings): deliver `allowedMcpServers` and `deniedMcpServers` from the claude.ai admin console
* [Security](/docs/en/security): the threat model these controls defend against
* [Claude Enterprise Administrator Guide](https://claude.com/resources/tutorials/claude-enterprise-administrator-guide): SSO, SCIM, seat management, and rollout playbook