# Deploy managed settings
Source: https://code.claude.com/docs/en/managed-settings

Deploy managed settings to every developer's machine: delivery mechanisms per OS, how Claude Code combines managed sources, and how to verify enforcement.

Managed settings are the settings your organization deploys to every developer's machine. Claude Code applies them above every other level, so no user, project, local, or `--settings` value overrides them, apart from a few [security-sensitive exceptions](/docs/en/settings#exceptions-to-managed-settings-precedence) where a stricter value from a lower level still counts.

This page is for the administrator who deploys managed settings or debugs why one isn't applying. To decide what to enforce, start with the [Decide what to enforce](/docs/en/admin-setup#decide-what-to-enforce) table. For the claude.ai console path, see [Server-managed settings](/docs/en/server-managed-settings). For which file a developer's own values go in, see [Settings](/docs/en/settings).

## Deploy a managed settings file

A `managed-settings.json` file is the quickest way to put a policy on each machine. Read [Choose a delivery mechanism](#choose-a-delivery-mechanism) first if you haven't picked how to deliver managed settings, if your devices are under MDM, or if developers run cloud sessions.

**1. Write managed-settings.json**

Write a `managed-settings.json` file that contains the keys you've decided to enforce, in the same JSON shape as `settings.json`. The [Decide what to enforce](/docs/en/admin-setup#decide-what-to-enforce) table lists the keys behind each control, and each entry in the [settings reference](/docs/en/settings-reference) says whether a managed source can set it.

This example adds two [`Read` deny rules](/docs/en/permissions#read-and-edit) and turns off `bypassPermissions` mode. It also sets `allowManagedPermissionRulesOnly`, which limits the [permission rules](/docs/en/settings-reference#allowmanagedpermissionrulesonly) that apply from user, project, and local files and from `--allowedTools`:

```json managed-settings.json
{
  "permissions": {
    "deny": [
      "Read(./.env)",
      "Read(./secrets/**)"
    ],
    "disableBypassPermissionsMode": "disable"
  },
  "allowManagedPermissionRulesOnly": true
}
```

With `Read` rules alone, programs such as [scripts](/docs/en/permissions#what-read-and-edit-rules-cover) and [MCP servers](/docs/en/permissions#limit-file-access-through-mcp-servers) can still open the denied files. To limit which MCP servers your developers can run, [set a managed MCP allowlist](/docs/en/managed-mcp#restrict-the-allowlist-to-managed-settings-only).

For a fuller example that shows the shape of more managed keys, including the login method, models, MCP servers, and marketplaces, see [An organization's managed settings](/docs/en/settings-example#an-organizations-managed-settings).

**2. Place the file on each machine**

Save the file as `managed-settings.json` in the system directory for the operating system, using whatever tooling already places files on your fleet:

* **macOS**: `/Library/Application Support/ClaudeCode/managed-settings.json`
* **Linux and WSL**: `/etc/claude-code/managed-settings.json`
* **Windows**: `C:\Program Files\ClaudeCode\managed-settings.json`
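
If you script the rollout, a minimal sketch like this one maps each operating system to its path above and refuses to install a file that isn't a JSON object. The function names `managed_settings_path` and `install_policy` are hypothetical, and the check covers JSON syntax only, not whether each key is valid.

```python
import json
import platform
from pathlib import Path, PurePath, PurePosixPath, PureWindowsPath

# System directories from the list above, keyed by platform.system().
# WSL reports "Linux", so it resolves to /etc/claude-code.
SYSTEM_DIRS = {
    "Darwin": PurePosixPath("/Library/Application Support/ClaudeCode"),
    "Linux": PurePosixPath("/etc/claude-code"),
    "Windows": PureWindowsPath(r"C:\Program Files\ClaudeCode"),
}


def managed_settings_path(system: str) -> PurePath:
    """Hypothetical helper: return the policy file path for an OS name."""
    return SYSTEM_DIRS[system] / "managed-settings.json"


def install_policy(policy_text: str, destination: Path) -> None:
    """Hypothetical helper: check the JSON, then write it to destination."""
    policy = json.loads(policy_text)  # Raises ValueError on malformed JSON.
    if not isinstance(policy, dict):
        raise ValueError("managed-settings.json must contain a JSON object")
    destination.parent.mkdir(parents=True, exist_ok=True)
    destination.write_text(policy_text, encoding="utf-8")


if __name__ == "__main__":
    # Print where the file belongs on this machine.
    print(managed_settings_path(platform.system()))
```

Writing to these directories normally needs root or administrator rights, so run the install step from your fleet tooling rather than as the developer.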

**3. Confirm the policy applied**

On one machine, run `/status` inside Claude Code in a terminal.

When the file applies, the output lists it as a setting source:

```text
Setting sources: Enterprise managed settings (file)
```

If the file is listed, roll out to the rest of the fleet. Otherwise, see [Check that a policy is in force](#check-that-a-policy-is-in-force).

## Choose a delivery mechanism

The file in the steps above is one of four ways to get managed settings onto a machine. Every mechanism carries the same policy keys as a `settings.json` file, so the [settings reference](/docs/en/settings-reference) applies to all of them. A few keys are tied to particular sources, and each entry's Scope line says which:

* **Delivery controls**: [`policyHelper`](/docs/en/settings-reference#policyhelper), [`wslInheritsWindowsSettings`](/docs/en/settings-reference#wslinheritswindowssettings), and [`managedSourcesBehavior`](/docs/en/settings-reference#managedsourcesbehavior)
* **Gateway login keys**: [`forceLoginGatewayUrl`](/docs/en/settings-reference#forcelogingatewayurl), [`gatewayInternalNetworks`](/docs/en/settings-reference#gatewayinternalnetworks), [`inferenceIdpOidc`](/docs/en/settings-reference#inferenceidpoidc), and the `"gateway"` value of [`forceLoginMethod`](/docs/en/settings-reference#forceloginmethod)
* **Sign-in keys**: [`enforceAnthropicSignIn`](/docs/en/settings-reference#enforceanthropicsignin) and [`allowedAdminConsoleOrgUUIDs`](/docs/en/settings-reference#allowedadminconsoleorguuids)

With a managed settings file or an MDM profile, everyone it reaches gets one policy. To give one group of developers a different policy, deploy a different file or profile to that group. On an Enterprise plan, you can also [give each group its own configuration](/docs/en/server-managed-settings#give-groups-different-settings) in server-managed settings. A self-hosted [Claude apps gateway](/docs/en/claude-apps-gateway) delivers managed settings per IdP group.

When more than one mechanism delivers a policy to the same machine, Claude Code by default uses one and ignores the others. [How Claude Code combines managed sources](#how-claude-code-combines-managed-sources) gives the order and the opt-in that applies every source.

MDM and file-based delivery are together called endpoint-managed settings, because the policy is stored on the developer's device. With server-managed settings, Claude Code fetches the policy instead.

The following table compares the mechanisms by how you deliver them, when Claude Code reads them, and when each one fits:

| Mechanism | How you deliver it | When Claude Code reads it | Use it when |
| :- | :- | :- | :- |
| [Server-managed settings](/docs/en/server-managed-settings) | In the claude.ai admin console, or on a self-hosted [Claude apps gateway](/docs/en/claude-apps-gateway) | Fetched at startup and polled hourly; see [changes that need approval](#where-and-when-a-policy-applies) | You want one place to change policy for a claude.ai organization without touching each machine |
| MDM or OS-level policy | As a macOS configuration profile or a Windows `HKLM` registry value, through Jamf, Intune, Group Policy, or a similar tool; see [where each mechanism stores the policy](#where-each-mechanism-stores-the-policy) | Read at startup and checked for changes every 30 minutes | You already manage devices with MDM or Group Policy |
| File-based | As `managed-settings.json` in a system directory on each machine; see [where each mechanism stores the policy](#where-each-mechanism-stores-the-policy) | Read at startup and reloaded when a file changes | You have machines without MDM, Linux hosts, or images you build yourself |
| HKCU registry | As a Windows `HKCU` registry value; see [where each mechanism stores the policy](#where-each-mechanism-stores-the-policy) | Read at startup and checked for changes every 30 minutes; see [when Claude Code selects it](#how-claude-code-combines-managed-sources) | You can't write the machine-level `HKLM` key |

Starter templates for Jamf, Iru, Intune, and Group Policy are in the [MDM examples repository](https://github.com/anthropics/claude-code/tree/main/examples/mdm).

If your organization has the [HIPAA configuration](/docs/en/hipaa-setup#deploy-managed-settings) applied, see `settings-hipaa.json` and `README-hipaa.md` in the [settings examples repository](https://github.com/anthropics/claude-code/tree/main/examples/settings) for a fuller `managed-settings.json` with sandboxing, a network allowlist, credential protections, and local data retention.

For managed MCP servers, which you deploy alongside any of these through `managed-mcp.json` or provide through the [`managedMcpServers`](/docs/en/settings-reference#managedmcpservers) key, see [Managed MCP configuration](/docs/en/managed-mcp).

### Where and when a policy applies

A deployed policy reaches the developer's sessions as follows:

* **Surfaces**: on the developer's machine, the terminal, the VS Code and JetBrains extensions, the desktop app's Code tab, and [Agent SDK](/docs/en/agent-sdk/typescript) sessions read all of these sources. Agent SDK sessions load managed settings even when `settingSources` excludes the user, project, and local files.
* **Cloud sessions**: a session in an Anthropic-hosted environment doesn't read a device's MDM profile or file, so its policy has to come from server-managed settings. A session in a [self-hosted environment](/docs/en/self-hosted-environments) can also read the managed settings file in its runner image. By default it uses that file only when server-managed settings deliver no policy key, apart from the [keys Claude Code reads from every admin source](#keys-read-from-every-admin-source). [How Claude Code combines managed sources](#how-claude-code-combines-managed-sources) covers the opt-in that applies both.
* **Claude Tag sessions**: [Claude Tag](https://claude.com/docs/claude-tag/overview) sessions run in cloud environments but don't receive server-managed settings. In a [self-hosted environment](/docs/en/self-hosted-environments), they still read the managed settings file in the runner image. Configure Claude Tag itself in the [Claude Tag admin settings](https://claude.com/docs/claude-tag/admins/customize).
* **Cowork sessions**: [Cowork](https://claude.com/docs/cowork/overview) in the Claude Desktop app runs its sessions on Claude Code. In a Cowork session, Claude Code never fetches server-managed settings from the claude.ai admin console, even when the user signs in with a Team or Enterprise account, so which policy applies depends on where the session runs:

  * **On the user's machine**: by default, Claude Code in a Cowork session reads the MDM or OS-level policy and the managed settings file on that device, so deploy policy there.
  * **In a full VM sandbox**: when your Claude Desktop managed configuration sets [`requireCoworkFullVmSandbox`](https://claude.com/docs/third-party/claude-desktop/configuration#requirecoworkfullvmsandbox), Claude Code runs inside a virtual machine where the device's MDM policy and managed settings file aren't present.
  * **Remote Cowork sessions**: these run on Anthropic-managed VMs, where Claude Code has no device policy to read.

  In each case, claude.ai applies the admin console's [`strictKnownMarketplaces`](/docs/en/settings-reference#strictknownmarketplaces) and [`blockedMarketplaces`](/docs/en/settings-reference#blockedmarketplaces) lists when anyone adds a marketplace from a git repository on claude.ai or from Cowork's **Customize** or **Plugins** page. [How restrictions work](/docs/en/plugins/org#restrict-what-users-can-install) describes that check. The [surface coverage](/docs/en/model-config#surface-coverage) table compares Cowork with the other surfaces.

  If you set [`browserExternalPageTools`](/docs/en/settings-reference#browserexternalpagetools) or [`disableBrowserExternalNavigation`](/docs/en/settings-reference#disablebrowserexternalnavigation), you also [restrict the desktop app's built-in browser](/docs/en/desktop#external-browsing-settings-also-apply-to-cowork-and-chat) in chat and in local, full VM sandbox, and remote Cowork sessions. The desktop app reads these two keys itself, separately from Claude Code, from the admin console, the device's MDM policy, or its managed settings file.
* **Running sessions**: most changes reach a running session on the schedule in the [delivery mechanism table](#choose-a-delivery-mechanism), without a restart.
  * Changes to [`forceRemoteSettingsRefresh`](/docs/en/settings-reference#forceremotesettingsrefresh), [`requiredMinimumVersion`](/docs/en/settings-reference#requiredminimumversion), [some server-managed settings](/docs/en/server-managed-settings#fetch-and-caching-behavior), and [some user-editable keys](/docs/en/settings#when-edits-take-effect) take effect at the next session start.
  * A new or changed [`policyHelper`](/docs/en/settings-reference#policyhelper) entry takes effect at the next launch. If server-managed settings shadow the helper at that launch, the helper runs as soon as a fetch reports those settings removed.
* **Changes that need approval**: a server-managed change that [needs approval](/docs/en/server-managed-settings#security-approval-dialogs), such as a hook or an `env` variable, waits for the developer's approval when Claude Code asks for it. [Security approval dialogs](/docs/en/server-managed-settings#security-approval-dialogs) lists sessions that apply the change without asking.
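
To spot session types that your deployment doesn't reach, you can model the list above as a lookup table. In this sketch the session and source labels and the `uncovered` function are hypothetical, `"server"` stands for the claude.ai admin console, and the marketplace and browser keys that apply outside Claude Code are left out.

```python
# Hypothetical labels: which managed sources each session type can read.
SOURCES_READ = {
    "local": {"server", "mdm", "file", "hkcu"},
    "cloud-anthropic-hosted": {"server"},
    "cloud-self-hosted": {"server", "runner-file"},
    "claude-tag-anthropic-hosted": set(),
    "claude-tag-self-hosted": {"runner-file"},
    "cowork-local": {"mdm", "file"},
    "cowork-full-vm": set(),
    "cowork-remote": set(),
}


def uncovered(session_types: list[str], deployed: set[str]) -> list[str]:
    """Hypothetical helper: session types that read none of the deployed sources."""
    return [s for s in session_types if not SOURCES_READ[s] & deployed]


in_use = ["local", "cloud-anthropic-hosted", "cowork-local"]
print(uncovered(in_use, {"server"}))         # ['cowork-local']
print(uncovered(in_use, {"file"}))           # ['cloud-anthropic-hosted']
print(uncovered(in_use, {"server", "mdm"}))  # []
```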

### Where each mechanism stores the policy

The keys are the same everywhere, but each mechanism stores them in a different place and shape:

* **Server-managed**: Anthropic's servers, or your gateway, hold the policy. Claude Code keeps a local cache that it [can apply at startup](/docs/en/server-managed-settings#fetch-and-caching-behavior).
* **macOS configuration profile**: the `com.anthropic.claudecode` managed preferences domain. Use the same top-level keys as `managed-settings.json`, with nested settings as dictionaries and lists as plist arrays.
* **Windows HKLM registry**: the JSON as a `REG_SZ` or `REG_EXPAND_SZ` value named `Settings` under `HKLM\SOFTWARE\Policies\ClaudeCode`.
* **File-based**: `managed-settings.json`, an optional `managed-settings.d/` directory, and `managed-mcp.json` in the system directory: `/Library/Application Support/ClaudeCode/` on macOS, `/etc/claude-code/` on Linux and WSL, and `C:\Program Files\ClaudeCode\` on Windows. Claude Code doesn't read the legacy Windows path `C:\ProgramData\ClaudeCode\managed-settings.json`.

  You can deploy any of these files as a symbolic link, and Claude Code reads the file the link leads to. The policy still applies when the link leads outside the system directory or Claude Code can't confirm that it stays inside. A warning naming the file then appears in `/status` and `claude doctor`. To clear the warning, point the link at a target inside the system directory.
* **Windows HKCU registry**: the same `Settings` value under `HKCU\SOFTWARE\Policies\ClaudeCode`.
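
One way to keep the mechanisms in sync is to generate each shape from a single policy. This sketch uses only the Python standard library, and its function names are hypothetical. The plist output holds just the settings keys; your MDM tool still has to wrap them in a profile for the `com.anthropic.claudecode` domain.

```python
import json
import plistlib

POLICY = {
    "permissions": {
        "deny": ["Read(./.env)", "Read(./secrets/**)"],
        "disableBypassPermissionsMode": "disable",
    },
    "allowManagedPermissionRulesOnly": True,
}


def to_plist(policy: dict) -> bytes:
    """Hypothetical helper: nested objects become <dict>, lists become <array>."""
    return plistlib.dumps(policy)


def to_registry_value(policy: dict) -> str:
    """Hypothetical helper: the whole policy as one compact JSON string."""
    return json.dumps(policy, separators=(",", ":"))


def write_hklm(policy: dict) -> None:
    """Hypothetical helper: Windows only, and needs administrator rights."""
    import winreg  # Imported here because the module exists only on Windows.

    path = r"SOFTWARE\Policies\ClaudeCode"
    with winreg.CreateKeyEx(winreg.HKEY_LOCAL_MACHINE, path) as key:
        winreg.SetValueEx(key, "Settings", 0, winreg.REG_SZ, to_registry_value(policy))


print(to_plist(POLICY).decode("utf-8"))
print(to_registry_value(POLICY))
```

XML property lists have no null type, so `plistlib.dumps` raises an error if the policy contains a JSON `null`.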

### Split a file-based policy across teams

If several teams own parts of one policy, put each part in its own file in `managed-settings.d/`, next to `managed-settings.json` in the same system directory, instead of editing one shared file.

Claude Code merges `managed-settings.json` first, then every `*.json` file in the directory in alphabetical order. Name the files with numeric prefixes to control the order, such as `10-telemetry.json` and `20-security.json`. Claude Code ignores hidden files and files that don't end in `.json`.
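
The ordering can be sketched as follows. The `merge_order` function is hypothetical.

```python
def merge_order(drop_in_names: list[str]) -> list[str]:
    """Hypothetical helper: list files in the order they would be merged."""
    fragments = sorted(  # Alphabetical order.
        name
        for name in drop_in_names
        # Skip hidden files and non-JSON files.
        if name.endswith(".json") and not name.startswith(".")
    )
    return ["managed-settings.json"] + [f"managed-settings.d/{n}" for n in fragments]


names = ["20-security.json", ".draft.json", "README.md", "10-telemetry.json"]
for path in merge_order(names):
    print(path)
# managed-settings.json
# managed-settings.d/10-telemetry.json
# managed-settings.d/20-security.json
```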

When two files set the same key, Claude Code combines them by these rules:

* **Single values**, such as `"model": "opus"` or `"cleanupPeriodDays": 7`: the later file's value replaces the earlier one
* **Lists**, such as `permissions.deny` or `sandbox.network.allowedDomains`: the two lists combine, with duplicates removed
* **Nested blocks**, such as `env` or `sandbox`: the two blocks merge key by key, and each key inside follows these same rules
* **`fallbackModel`**: the later chain replaces the earlier one whole
* **[`extraKnownMarketplaces`](/docs/en/settings-reference#extraknownmarketplaces) and [`managedMcpServers`](/docs/en/settings-reference#managedmcpservers)**: a later entry with the same name replaces the earlier one whole
* **[`modelPicker`](/docs/en/settings-reference#modelpicker)**: the later lineup replaces the earlier one whole
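
To preview what a set of files combines into, the rules above can be sketched as a recursive merge. This is a model of the rules, not Claude Code's implementation. The `merge` function and the `TEAM` variable are hypothetical, and it assumes that `extraKnownMarketplaces` and `managedMcpServers` are objects keyed by entry name.

```python
REPLACE_WHOLE = {"fallbackModel", "modelPicker"}
# Assumption: both keys hold objects keyed by entry name.
REPLACE_BY_NAME = {"extraKnownMarketplaces", "managedMcpServers"}


def merge(earlier: dict, later: dict, top_level: bool = True) -> dict:
    """Hypothetical model of how two managed settings files combine."""
    result = dict(earlier)
    for key, new in later.items():
        old = result.get(key)
        if key not in result or (top_level and key in REPLACE_WHOLE):
            result[key] = new
        elif top_level and key in REPLACE_BY_NAME:
            # A later entry with the same name replaces the earlier one whole.
            result[key] = {**old, **new}
        elif isinstance(old, dict) and isinstance(new, dict):
            result[key] = merge(old, new, top_level=False)
        elif isinstance(old, list) and isinstance(new, list):
            combined = []
            for item in old + new:  # Keep the first copy of each entry.
                if item not in combined:
                    combined.append(item)
            result[key] = combined
        else:
            result[key] = new  # Single values: the later file wins.
    return result


telemetry = {
    "cleanupPeriodDays": 30,
    "env": {"TEAM": "platform"},  # TEAM is a hypothetical variable.
    "permissions": {"deny": ["Read(./.env)"]},
}
security = {
    "cleanupPeriodDays": 7,
    "permissions": {"deny": ["Read(./.env)", "Read(./secrets/**)"]},
}
merged = merge(telemetry, security)
print(merged["cleanupPeriodDays"])    # 7
print(merged["permissions"]["deny"])  # ['Read(./.env)', 'Read(./secrets/**)']
print(merged["env"])                  # {'TEAM': 'platform'}
```

Because lists combine, a later file can add a deny rule but can't remove one that an earlier file set.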

## How Claude Code combines managed sources

If you set your provider or gateway at claude.ai under [**Organization settings > Desktop 3P**](https://claude.ai/admin-settings/desktop-deployment), first read [which settings take priority](https://claude.com/docs/third-party/claude-desktop/admin-console-claude-code#which-settings-take-priority) in the Enterprise Admin Console guide.

When your organization delivers more than one managed source to the same machine, the [`managedSourcesBehavior`](/docs/en/settings-reference#managedsourcesbehavior) key decides what Claude Code does with the others:

* **`"first-wins"`, the default**: Claude Code selects one source by rank and ignores lower-ranked sources, apart from the keys in [Keys read from every admin source](#keys-read-from-every-admin-source). Run `/status` to [see the source it used and the ones it skipped](#read-the-source-in-/status).
* **`"merge"`**: Claude Code applies every admin source that delivers a policy key and [combines them](#compose-every-managed-source). Requires Claude Code v2.1.242 or later.

Both values rank the sources the same way. These terms recur in this section:

* **Policy key**: any settings key other than the two control keys, [`wslInheritsWindowsSettings`](/docs/en/settings-reference#wslinheritswindowssettings) and [`managedSourcesBehavior`](/docs/en/settings-reference#managedsourcesbehavior).
* **Admin source**: one of the first three sources below. The HKCU registry is user-writable and isn't one.

Under `"first-wins"`, Claude Code first checks the highest-ranked source that delivers a policy key. It can select a lower-ranked source when the higher one's policy keys are all [invalid](#find-entries-claude-code-dropped) or set to `{}`, or when server-managed settings contain only keys it doesn't recognize.

Claude Code checks the sources in this order, highest priority first:

1. Remote settings, delivered from claude.ai as [server-managed settings](/docs/en/server-managed-settings) or by a [Claude apps gateway](/docs/en/claude-apps-gateway). If you set a provider or `ANTHROPIC_BASE_URL`, [check the fetch outcome on a machine](/docs/en/server-managed-settings#verify-settings-delivery) to see whether Claude Code skips this source
2. MDM or OS-level policies: the macOS plist or the HKLM registry key
3. Managed settings files, `managed-settings.d/*.json` and `managed-settings.json` merged together
4. The HKCU registry on Windows. It also counts on WSL when the HKLM registry or the Windows managed settings file turns [`wslInheritsWindowsSettings`](/docs/en/settings-reference#wslinheritswindowssettings) on and the HKCU value sets it too. Claude Code selects it only when [no admin document is present above it](#present-admin-documents) and no [host-supplied parent settings](#let-an-embedding-host-add-policy) supply a restrictive key
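
A simplified model of the `"first-wins"` selection looks like this. The source labels and function names are hypothetical. The sketch assumes that a key set to `null` doesn't deliver policy, and it leaves out invalid or unrecognized keys, unreadable documents, and WSL.

```python
from typing import Optional

CONTROL_KEYS = {"wslInheritsWindowsSettings", "managedSourcesBehavior"}
ADMIN_RANK = ["remote", "mdm", "file"]  # Hypothetical labels, highest first.


def policy_values(document: dict) -> list:
    """Values of every key except the two control keys."""
    return [v for k, v in document.items() if k not in CONTROL_KEYS]


def select_source(sources: dict, parent_restricts: bool = False) -> Optional[str]:
    """Hypothetical model of which source "first-wins" selects."""
    for name in ADMIN_RANK:
        # Skip a source whose policy keys are all {} or (assumption) null.
        if any(v not in ({}, None) for v in policy_values(sources.get(name, {}))):
            return name
    # A non-null policy key, even {}, keeps an admin document present.
    admin_present = any(
        v is not None
        for name in ADMIN_RANK
        for v in policy_values(sources.get(name, {}))
    )
    if not admin_present and not parent_restricts and policy_values(sources.get("hkcu", {})):
        return "hkcu"
    return None


print(select_source({"mdm": {"model": "opus"}, "file": {"cleanupPeriodDays": 7}}))  # mdm
print(select_source({"remote": {"env": {}}, "file": {"model": "opus"}}))            # file
print(select_source({"hkcu": {"model": "opus"}}))                                   # hkcu
```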

This diagram shows the ranking, with examples of the cross-source keys Claude Code reads from the first three sources under either setting:

![Diagram showing the four managed settings sources ranked from remote settings at the top through MDM, managed settings files, and the HKCU registry at the bottom. By default Claude Code selects one source by rank; with managedSourcesBehavior set to merge, every admin source with a policy key contributes, combined by kind of key, and the HKCU registry stays out. A side panel shows that cross-source keys such as the sandbox locks, forceRemoteSettingsRefresh, and the per-variable env merge are read from every admin source, which excludes the HKCU registry.](https://mintcdn.com/claude-code/BRQmN0F9WxrhJJw0/images/managed-source-precedence.svg?fit=max\&auto=format\&n=BRQmN0F9WxrhJJw0\&q=85\&s=ba30452487b9286643ba2b0705a29448)

### When an admin document counts as present

In the [ranking of managed sources](#how-claude-code-combines-managed-sources), Claude Code doesn't select the user-writable HKCU registry while an admin document is present above it. A document is present when:

* It sets any policy key to a value other than `null`, even a value Claude Code can't read
* It is a managed settings file or `managed-settings.d` directory that exists but can't be read
* It is an HKLM value that is too large to read
* Outside WSL, it is an HKLM value that Windows denies access to
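
The four conditions can be sketched as one predicate. The `AdminDocument` class, its fields, and the error labels are hypothetical names used only to illustrate the rules.

```python
from dataclasses import dataclass, field
from typing import Optional

CONTROL_KEYS = {"wslInheritsWindowsSettings", "managedSourcesBehavior"}


@dataclass
class AdminDocument:
    """Hypothetical description of an admin document that exists."""
    kind: str  # For example "file" (file or directory) or "hklm".
    settings: dict = field(default_factory=dict)
    read_error: Optional[str] = None  # For example "too_large" or "access_denied".


def is_present(doc: AdminDocument, on_wsl: bool = False) -> bool:
    # Any policy key with a non-null value counts.
    if any(v is not None for k, v in doc.settings.items() if k not in CONTROL_KEYS):
        return True
    # A file or directory that exists but can't be read counts.
    if doc.kind == "file":
        return doc.read_error is not None
    # HKLM: too large always counts; access denied counts only outside WSL.
    if doc.kind == "hklm":
        return doc.read_error == "too_large" or (
            doc.read_error == "access_denied" and not on_wsl
        )
    return False


print(is_present(AdminDocument("file", {"model": None})))                   # False
print(is_present(AdminDocument("file", read_error="access_denied")))        # True
print(is_present(AdminDocument("hklm", read_error="access_denied"), True))  # False
```

The effect is that an admin document that breaks or becomes unreadable in these ways doesn't hand control to the user-writable HKCU value.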

On WSL, `/etc/claude-code` is user-writable as well, and the [`wslInheritsWindowsSettings`](/docs/en/settings-reference#wslinheritswindowssettings) entry says when the Windows documents stand above it.

### Keys read from every admin source

By default, Claude Code reads most keys only from the [source it selects](#how-claude-code-combines-managed-sources). A lower-ranked MDM policy or managed settings file can still set some keys, including:

* `sandbox.network.allowManagedDomainsOnly` and `sandbox.filesystem.allowManagedReadPathsOnly`: a `true` in any admin source turns the lock on. While a lock is on, Claude Code takes the union of the locked allowlist across every admin source. The network lock covers `sandbox.network.allowedDomains` together with `WebFetch(domain:...)` allow rules, and the filesystem lock covers `sandbox.filesystem.allowRead`.
* `allowAllClaudeAiMcps`
* `allowManagedMcpServersOnly`: a `true` in any admin source turns the MCP allowlist lock on. While the lock is on, the managed `allowedMcpServers` list comes from the highest-ranked admin source that sets one.

  The lock blocks servers only when a managed source or [parent settings](#let-an-embedding-host-add-policy) supply an `allowedMcpServers` list. Requires Claude Code v2.1.273 or later.
* `deniedMcpServers` and [`disableClaudeAiConnectors`](/docs/en/settings-reference#disableclaudeaiconnectors): an entry or a `true` in any admin source applies. Requires Claude Code v2.1.273 or later
* [`disableDirectMcpSkills`](/docs/en/settings-reference#disabledirectmcpskills): a `true` in any admin source turns off skills from MCP servers other than claude.ai connectors. To turn them on, set `false` in the highest-ranked admin source you use. Claude Code ignores a `false` in the HKCU registry. Skills from MCP servers require Claude Code v2.1.331 or later
* The sandbox binary paths `sandbox.bwrapPath` and `sandbox.socatPath`
* The sandbox `ripgrep` binary, [`sandbox.ripgrep`](/docs/en/settings-reference#sandbox-ripgrep)
* `sandbox.filesystem.disabled` and `sandbox.network.strictAllowlist`
* [`useAutoModeDuringPlan`](/docs/en/settings-reference#useautomodeduringplan), [`syncClaudeAiSkills`](/docs/en/settings-reference#syncclaudeaiskills), and [`syncClaudeAiPlugins`](/docs/en/settings-reference#syncclaudeaiplugins), where a `false` from any admin source turns the behavior off. Each key can only deny:
  * A `false` in the developer's [user or local settings](/docs/en/settings#exceptions-to-managed-settings-precedence) can turn the behavior off on their own machine too
  * For `useAutoModeDuringPlan`, a `false` in a user or local file the developer leaves out with an option such as [`--setting-sources`](/docs/en/cli-reference#cli-flags) doesn't count. Ignoring a left-out file requires Claude Code v2.1.314 or later
* [`enableArtifact`](/docs/en/settings-reference#enableartifact), where a `false` from any admin source turns the [Artifact tool](/docs/en/artifacts) off. A `false` in the developer's user, project, or local settings turns it off too, and no source turns it back on; see [which lower-level values still count](/docs/en/settings#exceptions-to-managed-settings-precedence). Requires Claude Code v2.1.242 or later
* [`maxEffortLevel`](/docs/en/settings-reference#maxeffortlevel), where the lowest cap in any admin source applies. If a developer sets a lower cap in their own settings or with `--settings`, Claude Code applies that one; no source can raise the cap. Requires Claude Code v2.1.267 or later
* A commit-trailer opt-out in `attribution`, or in the deprecated `includeCoAuthoredBy`, from any tier
* [`forceRemoteSettingsRefresh`](/docs/en/server-managed-settings)
* `env`, merged per variable across the admin sources: each variable comes from the highest-priority source that defines it, so lower sources fill in variables the higher ones leave unset. A few variables follow their own rules; [Per-key exceptions across managed sources](/docs/en/server-managed-settings#per-key-exceptions-across-managed-sources) names each one. Requires Claude Code v2.1.223 or later.
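
Four patterns recur in that list: any `true` turns a lock on, any `false` turns a feature off, the lowest cap wins, and `env` fills in per variable. This sketch models them for one key each. The function name and the variable names are hypothetical, and it ignores the variables that follow their own rules.

```python
EFFORT_ORDER = ["low", "medium", "high", "xhigh", "max"]  # Lowest first; "max" sets no cap.


def cross_source_keys(sources: list[dict]) -> dict:
    """Hypothetical model; sources are admin sources, highest priority first."""
    env = {}
    for source in reversed(sources):  # Higher-priority sources overwrite lower ones.
        env.update(source.get("env", {}))
    caps = [s["maxEffortLevel"] for s in sources if "maxEffortLevel" in s]
    return {
        # A true in any admin source turns the lock on.
        "allowManagedDomainsOnly": any(
            s.get("sandbox", {}).get("network", {}).get("allowManagedDomainsOnly") is True
            for s in sources
        ),
        # A false in any admin source turns the feature off.
        "artifactTurnedOff": any(s.get("enableArtifact") is False for s in sources),
        # The lowest cap applies; None means no admin source sets one.
        "maxEffortLevel": min(caps, key=EFFORT_ORDER.index) if caps else None,
        "env": env,
    }


# REGION and TEAM are hypothetical variable names.
remote = {"env": {"REGION": "eu"}, "maxEffortLevel": "high"}
mdm = {"env": {"REGION": "us", "TEAM": "infra"}, "enableArtifact": False}
file = {"maxEffortLevel": "medium", "sandbox": {"network": {"allowManagedDomainsOnly": True}}}

result = cross_source_keys([remote, mdm, file])
print(result["env"])             # {'REGION': 'eu', 'TEAM': 'infra'}
print(result["maxEffortLevel"])  # medium
```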

[`allowedProviders`](/docs/en/settings-reference#allowedproviders) has its own rule: its entry's Scope note says how a list set on the machine combines with a server-managed one. Requires Claude Code v2.1.285 or later.

To see when a `customHeadersHelper` command in a machine's managed settings takes precedence over server-managed settings, read [that key's Scope note in the settings reference](/docs/en/settings-reference#customheadershelper).

When an admin source sets `allowManagedMcpServersOnly` or an `allowedMcpServers` list and that value isn't the one in force, `/status` and `claude doctor` name that source and key.

#### Which managed source supplies login keys

On a machine with an MDM policy or managed settings file, Claude Code takes the login keys from that policy or file, even when [remote settings](#how-claude-code-combines-managed-sources) set the same key. Settings from the claude.ai admin console are remote settings, so set login keys such as [`forceLoginOrgUUID`](/docs/en/settings-reference#forceloginorguuid) in the MDM policy or file.

If a machine has both an MDM policy and a managed settings file, use the MDM policy. When Claude Code [would select that policy over the file](#how-claude-code-combines-managed-sources), it ignores login keys in the file, [even under `managedSourcesBehavior: "merge"`](#compose-every-managed-source).

The login keys are:

* `forceLoginOrgUUID`, and `forceLoginMethod` when it's set to `"claudeai"` or `"console"`: if the policy or file omits either key, the value in remote settings applies. Until every client runs v2.1.299 or later, set the keys in [server-managed settings](/docs/en/server-managed-settings) from claude.ai as well
* The [gateway login keys](#choose-a-delivery-mechanism): Claude Code doesn't use a value in remote settings for the gateway sign-in
* [`allowedAdminConsoleOrgUUIDs`](/docs/en/settings-reference#allowedadminconsoleorguuids): Claude Code ignores a value in remote settings
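
For a machine that has an MDM policy or a managed settings file, these rules can be sketched as follows. The `login_keys` function and the sample values are hypothetical. On a machine with both, pass `mdm` only when Claude Code would select the MDM policy over the file.

```python
from typing import Optional

# Keys that fall back to remote settings when the policy or file omits them.
FALLBACK_KEYS = ("forceLoginOrgUUID", "forceLoginMethod")
# Keys for which a remote value isn't used.
LOCAL_ONLY_KEYS = (
    "forceLoginGatewayUrl",
    "gatewayInternalNetworks",
    "inferenceIdpOidc",
    "allowedAdminConsoleOrgUUIDs",
)


def login_keys(remote: dict, mdm: Optional[dict], file: Optional[dict]) -> dict:
    """Hypothetical model of which login key values take effect."""
    # When the MDM policy is selected over the file, login keys in the file are ignored.
    local = mdm if mdm is not None else (file or {})
    result = {k: local[k] for k in FALLBACK_KEYS + LOCAL_ONLY_KEYS if k in local}
    for key in FALLBACK_KEYS:
        if key in result or key not in remote:
            continue
        if key == "forceLoginMethod" and remote[key] == "gateway":
            continue  # The "gateway" value is a gateway login key.
        result[key] = remote[key]
    return result


# "org-remote" and "org-file" are placeholders, not real UUIDs.
remote = {"forceLoginOrgUUID": "org-remote", "forceLoginMethod": "claudeai"}
print(login_keys(remote, None, {"forceLoginOrgUUID": "org-file"}))
# {'forceLoginOrgUUID': 'org-file', 'forceLoginMethod': 'claudeai'}
```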

When a [policy helper](#compute-the-policy-with-a-helper-program) [outputs managed settings](/docs/en/settings-reference#write-the-helper-output), that output replaces most settings in the policy or file. If you use one, copy the values of these login keys into its output so that they still apply:

* `forceLoginOrgUUID`
* `forceLoginMethod`
* `forceLoginGatewayUrl`
* `gatewayInternalNetworks`
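
A minimal sketch of that copy step, assuming your helper has the deployed policy available as a dictionary. The `carry_login_keys` function and the sample values are hypothetical.

```python
LOGIN_KEYS = (
    "forceLoginOrgUUID",
    "forceLoginMethod",
    "forceLoginGatewayUrl",
    "gatewayInternalNetworks",
)


def carry_login_keys(policy: dict, computed: dict) -> dict:
    """Hypothetical helper: add the policy's login keys to computed settings."""
    carried = {key: policy[key] for key in LOGIN_KEYS if key in policy}
    # Values from the deployed policy overwrite any the helper computed.
    return {**computed, **carried}


deployed = {"forceLoginMethod": "claudeai", "cleanupPeriodDays": 30}
output = carry_login_keys(deployed, {"model": "opus"})
print(output)  # {'model': 'opus', 'forceLoginMethod': 'claudeai'}
```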

### Compose every managed source

To have Claude Code apply every [admin source](#how-claude-code-combines-managed-sources) your organization delivers, set [`managedSourcesBehavior`](/docs/en/settings-reference#managedsourcesbehavior) to `"merge"` in the highest-ranked source you deploy. For a machine that doesn't receive server-managed settings, set the key in its MDM profile too. Requires Claude Code v2.1.242 or later.

> [!WARNING]
>
> Under `"merge"`, Claude Code adds a lower source's list entries, such as `permissions.allow` rules and hooks, to the policy. Turn it on only when developers can't create or edit an MDM policy or managed settings file on their machines.

The [`managedSourcesBehavior` entry](/docs/en/settings-reference#managedsourcesbehavior) shows how each kind of key combines. To confirm which sources combined on a machine, [read the `Setting sources` line in `/status`](#read-the-source-in-/status).
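
Before rolling out, you can check that the key sits in the highest-ranked source that actually reaches each kind of machine. This sketch is a pre-deployment check under that reading of the guidance above; the source labels and the function name are hypothetical.

```python
RANK = ["remote", "mdm", "file"]  # Hypothetical labels, highest first.


def merge_set_in_top_source(deployed: dict, receives_remote: bool = True) -> bool:
    """Hypothetical check: does the top source that reaches the machine opt in?"""
    reaching = [
        name for name in RANK
        if name in deployed and (name != "remote" or receives_remote)
    ]
    if not reaching:
        return False
    return deployed[reaching[0]].get("managedSourcesBehavior") == "merge"


deployed = {"remote": {"managedSourcesBehavior": "merge"}, "mdm": {"model": "opus"}}
print(merge_set_in_top_source(deployed))                         # True
print(merge_set_in_top_source(deployed, receives_remote=False))  # False
```

The second result is the case that calls for setting the key in the MDM profile too.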

### Compute the policy with a helper program

A [`policyHelper`](/docs/en/settings-reference#policyhelper) is an executable that your MDM policy or managed settings file names, and that Claude Code runs at startup to compute managed settings. When the selected source configures one and the helper emits a `managedSettings` object, **that object is the only managed settings for the session**. This includes the [keys otherwise read from every admin source](#keys-read-from-every-admin-source), apart from [a few keys](/docs/en/settings-reference#write-the-helper-output).

For what counts as a failed helper run and how Claude Code responds to one, see [Helper failures](/docs/en/settings-reference#helper-failures).
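
This sketch shows the general shape of a helper that varies the policy by team. It assumes that the helper writes a JSON object with a top-level `managedSettings` key to standard output; confirm the exact format in [the helper output reference](/docs/en/settings-reference#write-the-helper-output). The team file path, team name, and function names are hypothetical.

```python
#!/usr/bin/env python3
import copy
import json
from pathlib import Path

# Hypothetical path; it should be writable only by administrators.
TEAM_FILE = Path("/etc/example-corp/team")

# The output replaces other managed settings, so it carries the full baseline.
BASELINE = {
    "permissions": {
        "deny": ["Read(./.env)"],
        "disableBypassPermissionsMode": "disable",
    },
    "allowManagedPermissionRulesOnly": True,
}


def read_team() -> str:
    """Return the team name, or "default" when the file can't be read."""
    try:
        return TEAM_FILE.read_text(encoding="utf-8").strip()
    except OSError:
        return "default"


def build_output(team: str) -> dict:
    settings = copy.deepcopy(BASELINE)
    if team == "payments":  # Hypothetical team with an extra deny rule.
        settings["permissions"]["deny"].append("Read(./secrets/**)")
    return {"managedSettings": settings}


if __name__ == "__main__":
    # Assumption: Claude Code reads this JSON from standard output.
    print(json.dumps(build_output(read_team())))
```

Reading the team from an administrator-owned file, rather than an environment variable, keeps developers from choosing their own policy.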

### Let an embedding host add policy

When another application launches Claude Code, such as Claude Desktop, an IDE extension, or an Agent SDK app, that host can pass its own managed settings through the SDK `managedSettings` option. Claude Code calls these parent settings.

By default, Claude Code can ignore parent settings when an [admin source](#how-claude-code-combines-managed-sources) supplies the policy. To merge them with that policy, set [`parentSettingsBehavior`](/docs/en/settings-reference#parentsettingsbehavior) to `"merge"` in the highest-priority managed source. In a Claude Desktop Code tab session where [a gateway's `code` settings apply](/docs/en/claude-apps-gateway-config#apply-code-settings-in-the-code-tab), Claude Code merges them by default.

> [!WARNING]
>
> Claude Code [filters parent settings](/docs/en/claude-apps-gateway#restrict-parent-settings), but some keys that pass the filter can grant access. Unless you also set the [`allowManaged*Only` locks](/docs/en/claude-apps-gateway#deploy-the-locks), the host's permission allow rules and sandbox allowlists apply. For keys such as `availableModels`, see [Settings the locks don't cover](/docs/en/claude-apps-gateway#settings-the-locks-dont-cover).

A [`policyHelper`](/docs/en/settings-reference#policyhelper) can turn parent merging off. Its entry says when.
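
To review a policy that turns parent merging on, a sketch like this one lists the locks it leaves unset. It checks the five `allowManaged*Only` keys in [Deploy the locks](/docs/en/claude-apps-gateway#deploy-the-locks). The function names are hypothetical.

```python
# The five allowManaged*Only locks.
LOCKS = [
    "allowManagedPermissionRulesOnly",
    "allowManagedMcpServersOnly",
    "allowManagedHooksOnly",
    "sandbox.network.allowManagedDomainsOnly",
    "sandbox.filesystem.allowManagedReadPathsOnly",
]


def lookup(settings: dict, dotted_key: str):
    """Follow a dotted key through nested objects; None if any part is missing."""
    value = settings
    for part in dotted_key.split("."):
        if not isinstance(value, dict):
            return None
        value = value.get(part)
    return value


def missing_locks(policy: dict) -> list[str]:
    """Hypothetical check: unset locks in a policy that merges parent settings."""
    if policy.get("parentSettingsBehavior") != "merge":
        return []
    return [lock for lock in LOCKS if lookup(policy, lock) is not True]


policy = {
    "parentSettingsBehavior": "merge",
    "allowManagedPermissionRulesOnly": True,
    "sandbox": {"network": {"allowManagedDomainsOnly": True}},
}
print(missing_locks(policy))
# ['allowManagedMcpServersOnly', 'allowManagedHooksOnly', 'sandbox.filesystem.allowManagedReadPathsOnly']
```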

#### Keep Cowork folder access when only managed rules apply

[Cowork](https://claude.com/docs/cowork/overview) sessions in the Claude Desktop app run on Claude Code with allow rules that Cowork supplies for their working folders, such as the folder the user connects.

If you set [`allowManagedPermissionRulesOnly`](/docs/en/settings-reference#allowmanagedpermissionrulesonly), file edits in those folders lose their pre-approval. In a Cowork session that asks before edits, Cowork can't show the permission prompt. Claude then reports each write as blocked and gives a protected location or a path outside the connected folder as the reason.

To restore the writes, add allow rules for those folders to the managed source Claude Code [selects](#precedence-within-the-managed-tier) on those machines: on an MDM-managed fleet, that's the MDM policy rather than a separate managed settings file. This example uses the file form, and an MDM policy takes the same keys. It keeps `allowManagedPermissionRulesOnly` set and allows edits under a `CoworkProjects` folder in each user's home directory; replace the path with the folders your users connect:

```json managed-settings.json
{
  "allowManagedPermissionRulesOnly": true,
  "permissions": {
    "allow": [
      "Edit(~/CoworkProjects/**)"
    ]
  }
}
```

After you deploy the policy, Claude can save files under that folder in a new Cowork session. [Read and Edit rules](/docs/en/permissions#read-and-edit) cover the path syntax, including the `//` form for absolute paths.
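
If users connect several folders, you can generate the rules from a list. This sketch handles POSIX-style paths only, uses `~/` for home-relative folders and `//` for absolute ones, and its function names and the `/srv/shared` folder are hypothetical.

```python
import json


def edit_rule(folder: str) -> str:
    """Hypothetical helper: an Edit allow rule for everything under folder."""
    folder = folder.rstrip("/")
    if folder.startswith("~/"):
        pattern = folder
    elif folder.startswith("/"):
        pattern = "//" + folder.lstrip("/")  # Absolute paths use the // form.
    else:
        raise ValueError(f"expected a ~/ or absolute path: {folder}")
    return f"Edit({pattern}/**)"


def cowork_policy(folders: list[str]) -> dict:
    return {
        "allowManagedPermissionRulesOnly": True,
        "permissions": {"allow": [edit_rule(f) for f in folders]},
    }


# /srv/shared is a hypothetical shared folder.
print(json.dumps(cowork_policy(["~/CoworkProjects", "/srv/shared/"]), indent=2))
```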

### What a developer can change

Some managed keys set a default that a developer can change with a flag, a command, or an environment variable.

The following table shows five of those keys, how a developer changes each one, and the key you deploy to limit the choice:

| Managed key | How a developer changes it | Key that limits the choice |
| :- | :- | :- |
| [`model`](/docs/en/settings-reference#model) | `--model`, `ANTHROPIC_MODEL`, `/model` | [`deniedModels`](/docs/en/settings-reference#deniedmodels), or [`availableModels`](/docs/en/settings-reference#availablemodels) plus [`enforceAvailableModels`](/docs/en/settings-reference#enforceavailablemodels) to cover the model picker's Default option |
| [`fallbackModel`](/docs/en/settings-reference#fallbackmodel) | `--fallback-model` | `deniedModels` or `availableModels` |
| [`permissions.defaultMode`](/docs/en/settings-reference#permissions-defaultmode) | `--permission-mode`, `--dangerously-skip-permissions`, `Shift+Tab` during a session | A [key that blocks one mode](/docs/en/permissions#permission-modes), such as [`permissions.disableBypassPermissionsMode`](/docs/en/settings-reference#permissions-disablebypasspermissionsmode) |
| [`effortLevel`](/docs/en/settings-reference#effortlevel) | `--effort`, `/effort`, `CLAUDE_CODE_EFFORT_LEVEL` | [`maxEffortLevel`](/docs/en/settings-reference#maxeffortlevel), which caps the level |
| [`autoCompactWindow`](/docs/en/settings-reference#autocompactwindow) | [`--autocompact`](/docs/en/model-config#set-the-auto-compact-window), `CLAUDE_CODE_AUTO_COMPACT_WINDOW` | A managed [`env`](/docs/en/settings-reference#env) value for that variable, which also overrides the flag. For Desktop and self-hosted runner sessions, see [which value takes precedence](/docs/en/settings-reference#how-env-values-interact-with-your-shell) |

For other keys, see the **Per-session overrides** lines in the [settings reference](/docs/en/settings-reference#all-settings).
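
As a minimal sketch, the file below pairs three defaults from the table with the keys that limit them. The key names come from the table. The values (the model aliases, the effort levels, and the `"disable"` string) are assumptions, so check each one against its settings reference entry:

```json managed-settings.json theme={null}
{
  "model": "sonnet",
  "availableModels": ["sonnet", "haiku"],
  "enforceAvailableModels": true,
  "effortLevel": "medium",
  "maxEffortLevel": "high",
  "permissions": {
    "defaultMode": "default",
    "disableBypassPermissionsMode": "disable"
  }
}
```

Under these assumptions, a developer could still switch to the other listed model or raise the effort level up to the cap, but couldn't pick an unlisted model or enter `bypassPermissions` mode.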

Managed settings also have these limits:

* **Local admin rights**: a developer who is an administrator on the machine can edit the managed source itself. That's why MDM tooling can redeploy the profile or file on a schedule, and why the HKLM registry and the macOS managed preferences domain exist.
* **The server-managed cache**: a developer's edit to the local cache [can apply at startup](/docs/en/server-managed-settings#security-considerations).
* **A repository's API key**: a developer who runs Claude Code with a Console organization's API key from a repository's settings [can lose server-managed settings](/docs/en/server-managed-settings#security-considerations).
* **Other tools**: managed settings bind Claude Code only. They don't apply when a developer calls the API from another tool.
* **Allow rules and allowlists**: a developer can [add entries](/docs/en/settings#lists-merge-instead-of-overriding) to lists such as `permissions.allow` and `allowedMcpServers`, so deploy the list's [`allowManaged*Only` key](#managed-only-settings) where it has one. With [`allowManagedPermissionRulesOnly`](/docs/en/settings-reference#allowmanagedpermissionrulesonly), move the deny and ask rules you rely on into managed settings too.
* **Allow rules that widen the sandbox**: if you set `allowManagedPermissionRulesOnly`, a developer can still add these allow rules:
  * **`WebFetch(domain:...)` rules**: to stop them, set [`allowManagedDomainsOnly`](/docs/en/settings-reference#sandbox-network-allowmanageddomainsonly) to `true`
  * **`Edit` rules**: you can't lock out the ones in a developer's user settings or `--settings` file
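
The **Allow rules and allowlists** item can be sketched as a file that deploys each list together with its lock. The two rules, the hypothetical server name `internal-docs`, and the `serverName` entry shape are assumptions for illustration:

```json managed-settings.json theme={null}
{
  "allowManagedPermissionRulesOnly": true,
  "permissions": {
    "deny": ["Read(./.env)"],
    "ask": ["Bash(git push *)"]
  },
  "allowManagedMcpServersOnly": true,
  "allowedMcpServers": [
    { "serverName": "internal-docs" }
  ]
}
```

The deny and ask rules sit in the managed file so the policy doesn't depend on rules in a developer's own settings.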

## Check that a policy is in force

When a developer reports that a policy isn't applying, or you want to confirm a rollout on one machine before pushing it to the fleet, run two commands on that machine: `/status` shows which managed source Claude Code selected, and `claude doctor` lists what it dropped.

### Read the source in /status

To see which managed source Claude Code selected, run `/status` inside the [Claude Code CLI](/docs/en/quickstart) in a terminal on the developer's machine and read the `Setting sources` line. In the [Claude Desktop](/docs/en/desktop) Code tab, the command opens a card that doesn't show this line.

When a managed source is in effect, the line lists `Enterprise managed settings` with the source that Claude Code selected in parentheses:

* `(remote)`: server-managed settings from claude.ai or a gateway
* `(plist)` or `(HKLM)`: an MDM or OS policy
* `(file)`, `(drop-ins)`, or `(file + drop-ins)`: `managed-settings.json`, the drop-in directory, or both
* `(remote + file, merged)`, or another list ending in `, merged`: your organization [composes every managed source](#compose-every-managed-source), and Claude Code merged the listed sources into the policy. A lower source can still supply `env` variables without appearing in the list. Requires Claude Code v2.1.242 or later
* `(HKCU)`: the user-writable registry fallback
* `(parent process)`: an [embedding host](#let-an-embedding-host-add-policy) supplied the settings
* `(helper)`: a [`policyHelper`](/docs/en/settings-reference#policyhelper) configured by the selected MDM or file source

These `/status` lines name a managed source that reached the machine and that Claude Code didn't select:

* `Skipped sources`: Claude Code selected another source. [How Claude Code combines managed sources](#how-claude-code-combines-managed-sources) gives the order. Requires Claude Code v2.1.242 or later.
* `Partly applied sources`: the developer is signed in to an Enterprise Admin Console organization, and some of the source's settings [apply alongside the organization's](https://claude.com/docs/third-party/claude-desktop/admin-console-claude-code#which-settings-take-priority). Requires Claude Code v2.1.336 or later.

On v2.1.242 or later, if no `/status` line names a source you deployed, check that source:

* **Managed settings file or MDM policy**: confirm that it sits at [the location for the OS](#where-each-mechanism-stores-the-policy) and contains a [policy key](#how-claude-code-combines-managed-sources)
* **Server-managed settings**: on v2.1.248 or later, run `claude doctor` in a shell on the developer's machine to see the [fetch outcome](/docs/en/server-managed-settings#verify-settings-delivery)

### Find entries Claude Code dropped

If your managed settings file, MDM profile, registry value, or server-managed payload fails schema validation, Claude Code first repairs what it can by skipping individual invalid entries, such as one invalid permission rule, and warns about each one. It then drops any value that still fails validation, unless the value belongs to a key that [fails closed](#keys-that-fail-closed).

Claude Code is stricter with the `managedSettings` that a [`policyHelper`](/docs/en/settings-reference#policyhelper) emits. It makes the same entry repairs, but any schema violation that remains fails the whole helper run. If that happens at startup, Claude Code refuses to start, as it does for a helper that exits non-zero.
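
The deliberately invalid sketch below shows the difference between the two paths. It assumes that a numeric permission rule counts as a repairable entry and that a numeric `model` counts as a value that still fails:

```json theme={null}
{
  "model": 4,
  "permissions": {
    "deny": ["Read(./.env)", 42]
  }
}
```

In a managed settings file, Claude Code would skip the `42` entry, keep the `Read` rule, and drop `model`. As a helper's `managedSettings`, the `42` entry would be repaired the same way, but the invalid `model` would fail the whole run.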

When a managed settings file, drop-in file, MDM plist, or HKLM registry value is present but can't be parsed as a JSON object, Claude Code refuses to start and prints [an error naming the source](/docs/en/errors#managed-settings-document-could-not-be-parsed), even when another admin source delivers a valid policy. Each source fails this way when:

* **Managed settings file or drop-in file**: the file isn't valid JSON, or its top level isn't an object
* **MDM plist**: macOS's `plutil` reports the plist malformed, or its converted content isn't a JSON object
* **HKLM registry value**: the `Settings` value isn't a string, is empty, or doesn't hold a JSON object

Three source states don't cause this refusal:

* An absent file, profile, or registry value isn't a failure; Claude Code runs without that source.
* An empty managed settings file counts as `{}`.
* A malformed value in the user-writable HKCU registry key never blocks launch. Claude Code reports it as a notice in `/status` and `claude doctor` instead.
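
Valid JSON isn't enough on its own. This deliberately broken sketch, with a placeholder rule, passes a syntax check, but its top level is an array rather than an object, so as a managed settings file it should trigger the refusal:

```json theme={null}
[
  {
    "permissions": {
      "deny": ["Read(./.env)"]
    }
  }
]
```

Removing the outer brackets leaves an object at the top level, which is the shape Claude Code expects.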

If a managed settings file, drop-in file, `managed-settings.d/` directory, or MDM profile exists but can't be read, and no admin source supplies a policy, the outcome depends on why the read failed:

* If the operating system denied the read, for example on a root-only file, every session starts without that source's policies. `/status` and `claude doctor` record the failure, and a run with `-p` also prints it to stderr.
* For any other read failure, such as an I/O error, every session exits at startup with [a message to contact an administrator](/docs/en/errors#unable-to-read-managed-policy-settings).

To find a dropped entry, look in one of three places:

* Interactive sessions show a dialog at startup listing the invalid entries.
* Non-interactive runs with `-p` print a summary to stderr.
* [`claude doctor`](/docs/en/debug-your-config) lists each invalid entry with its source and field.

#### Keys that fail closed

Some top-level keys have a single restrictive value, such as `allowManagedPermissionRulesOnly`, `disableAutoMode`, or `skipDangerousModePermissionPrompt`. When a managed source sets one of them to something Claude Code can't read, the key takes its restrictive value until you fix it. The report says the key `was present but invalid` and names the value Claude Code treats it as. For a key inside `sandbox`, see [Invalid values inside `sandbox`](#invalid-values-inside-sandbox).

These cases don't fail closed:

* A `null` removes the key.
* In settings you deploy, an invalid `disableAllHooks`, even a quoted Boolean, is dropped with a warning, because enforcing `true` would also unload your managed hooks. An invalid value from an [embedding host](#let-an-embedding-host-add-policy) can still turn off user, project, and local hooks.
* For every other Boolean key the rule covers, the string `"true"` or `"false"` reads as that Boolean, with a notice in `/status` asking you to drop the quotes.
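
This deliberately invalid sketch puts the rule and its three exceptions in one file. It assumes that `true` is the restrictive value of `allowManagedPermissionRulesOnly` and that `skipDangerousModePermissionPrompt` is a Boolean key:

```json theme={null}
{
  "allowManagedPermissionRulesOnly": "yes",
  "disableAutoMode": null,
  "disableAllHooks": "true",
  "skipDangerousModePermissionPrompt": "false"
}
```

By those rules, `allowManagedPermissionRulesOnly` would read as `true`, `disableAutoMode` would be removed, `disableAllHooks` would be dropped with a warning, and `skipDangerousModePermissionPrompt` would read as `false` with a notice in `/status`.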

Claude Code repairs the `permissions`, `autoMode`, `worktree`, and `attribution` blocks per field instead of dropping them whole:

* A lock inside one, such as `permissions.disableBypassPermissionsMode`, reads as its restrictive value.
* An invalid `permissions.defaultMode` reads as `default`.
* While a `deny` or `ask` list in `permissions` can't be read at all, Claude Code withholds `allow` and `additionalDirectories`, so the grants never apply without the restrictions written beside them. The report names each withheld grant and the list that couldn't be read.
* In `autoMode`, a `soft_deny` or `hard_deny` list that can't be read, or that lost an invalid entry, withholds `allow` and `environment` the same way.

The fail-closed rule for keys with a single restrictive value and the per-field repairs require Claude Code v2.1.282 or later.
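
As a sketch of the per-field repairs, this deliberately invalid `permissions` block has three problems. The rules, the directory, and the made-up mode `strict` are placeholders, and it assumes that a bare string is an unreadable `deny` list and that `true` isn't a valid value for the lock:

```json theme={null}
{
  "permissions": {
    "deny": "Read(./.env)",
    "allow": ["Bash(npm run test *)"],
    "additionalDirectories": ["~/shared"],
    "defaultMode": "strict",
    "disableBypassPermissionsMode": true
  }
}
```

Under those assumptions, Claude Code would withhold `allow` and `additionalDirectories` until `deny` becomes a list, read `defaultMode` as `default`, and keep bypass mode disabled.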

These keys have their own fallback:

| Field | Behavior when present but invalid |
| :- | :- |
| `allowedMcpServers` | Enforced as an empty allowlist until the value is fixed, so no MCP servers that users add are admitted. Servers your organization delivers through [`managedMcpServers`](/docs/en/settings-reference#managedmcpservers) still load, and `managed-mcp.json` servers load per [Servers that skip the allowlist check](/docs/en/managed-mcp#servers-that-skip-the-allowlist-check). An individual invalid entry is stripped and the valid subset is enforced. |
| [`allowedProviders`](/docs/en/settings-reference#allowedproviders) | Enforced as an empty allowlist until the value is fixed, so every API provider is refused and Claude Code doesn't start on the machine. If only an individual entry isn't a known provider name, Claude Code drops and reports that entry and enforces the rest. |
| `allowedHttpHookUrls` | Claude Code enforces an empty managed [allowlist](/docs/en/settings-reference#allowedhttphookurls) until you fix the value, so an HTTP hook runs only if another settings file lists its URL. If only an individual entry is invalid, Claude Code strips that entry and enforces the rest. |
| `httpHookAllowedEnvVars` | Claude Code enforces an empty managed [allowlist](/docs/en/settings-reference#httphookallowedenvvars) until you fix the value, so a header variable is interpolated only if another settings file names it. If only an individual entry is invalid, Claude Code strips that entry and enforces the rest. |
| `allowedChannelPlugins` | Claude Code enforces an empty allowlist until you fix the value, so no channel plugin passed to `--channels` is admitted. If only an individual entry is invalid, it strips that entry and enforces the rest. |
| `strictKnownMarketplaces` | Enforced as an empty allowlist until the value is fixed, so no [marketplace source](/docs/en/plugins/org#restrict-what-users-can-install) is admitted. An individual entry that is invalid or can't be enforced, such as a `hostPattern` regex that doesn't compile, is stripped and the valid subset is enforced. |
| `availableModels` | Enforced as an empty allowlist until fixed, so only the Default model is available; a non-string entry is stripped and the valid subset enforced. |
| [`availableModelsMatch`](/docs/en/settings-reference#availablemodelsmatch) | Treated as `exact` until the value is fixed. |
| [`allowedAdminConsoleOrgUUIDs`](/docs/en/settings-reference#allowedadminconsoleorguuids) | Treated as an empty list until the value is fixed. |
| `forceLoginOrgUUID` | No organization is permitted to log in until the value is fixed. |
| `gatewayInternalNetworks` | When the invalid value comes from the highest managed source on the machine, `/login` refuses new [cloud gateway](/docs/en/claude-apps-gateway#allow-a-gateway-on-public-address-space-you-own) sign-ins on that machine until the value is fixed. |
| `crossSessionInbound` | Treated as `refuse`, the most restrictive value, so inbound [cross-session messages](/docs/en/cross-session-messaging#control-inbound-messages) are refused until the value is fixed. The developer sees [a warning](/docs/en/errors#crosssessioninbound-must-be-one-of-accept-hold-refuse). |
| `deniedMcpServers` | An individual invalid entry is stripped and the valid subset is enforced. A wholly invalid value is dropped with a warning, since denying every server would block servers the policy never named. |
| [`deniedModels`](/docs/en/settings-reference#deniedmodels) | A non-string entry is stripped and the rest of the list is enforced. A wholly invalid value is dropped with a warning and blocks no models until it is fixed. |
| `blockedMarketplaces` | An individual invalid entry is stripped and the valid subset is enforced. An entry that parses but can never match, such as a `hostPattern` regex that doesn't compile, is kept with a warning. It blocks nothing until fixed, but [marketplace restrictions](/docs/en/plugins/org#restrict-what-users-can-install) stay active. A wholly invalid value is dropped with a warning, since blocking every marketplace would block sources the policy never named. |
| `sandbox` | When one value inside the block is invalid, Claude Code doesn't drop the whole block. For what happens to each kind of invalid field, see [Invalid values inside `sandbox`](#invalid-values-inside-sandbox). |
| `sandbox.credentials` | A recoverable invalid entry is degraded to `mode: "deny"` with a warning; an unrecoverable one is stripped; valid entries stay enforced. See [invalid credential entries](/docs/en/settings-reference#invalid-credential-entries-in-managed-settings). |
| `strictPluginOnlyCustomization` | Treated as `true`, locking all four surfaces (skills, agents, hooks, and MCP servers), when the value is neither a Boolean nor an array. An array entry that this version doesn't recognize as a surface locks nothing; a status note counts such entries so you can check them for typos. |
| `enabledPlugins` | An invalid entry is dropped with a warning and the other entries stay enforced. A value that isn't a map of plugin IDs, or whose every entry is invalid, is dropped whole with a warning. |

`allowedHttpHookUrls` and `httpHookAllowedEnvVars` merge across settings files, so entries in a developer's user, project, or local settings still apply while the managed list is empty.

The fallbacks for those two keys and for `allowedChannelPlugins` require Claude Code v2.1.267 or later; earlier versions drop the whole key when its value or any entry is invalid. The `strictKnownMarketplaces` and `blockedMarketplaces` fallbacks require Claude Code v2.1.277 or later; earlier versions drop the whole key when its value or any entry is invalid. The `strictPluginOnlyCustomization` and `enabledPlugins` fallbacks require Claude Code v2.1.282 or later.

`requiredMinimumVersion` and `requiredMaximumVersion` fail open by design: an invalid value is dropped rather than enforced.
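
The same mistake has opposite effects on an allowlist and a denylist, as this deliberately invalid sketch shows. The server names are hypothetical, the model alias is an assumption, and it assumes a bare string counts as a wholly invalid value for both MCP lists:

```json theme={null}
{
  "allowedMcpServers": "internal-docs",
  "deniedMcpServers": "legacy-tools",
  "availableModels": ["sonnet", 3]
}
```

By the table, `allowedMcpServers` would act as an empty allowlist and admit no user-added server, `deniedMcpServers` would be dropped with a warning and deny nothing, and `availableModels` would lose the `3` entry and enforce the rest.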

#### Invalid values inside `sandbox`

Claude Code validates each field in your managed `sandbox` block on its own, so one invalid value doesn't drop the whole block. This per-field handling requires Claude Code v2.1.283 or later. On earlier versions, an invalid value outside [`credentials`](/docs/en/settings-reference#invalid-credential-entries-in-managed-settings) causes Claude Code to drop every `sandbox` field except `credentials`.

The warning for an invalid field names the field and says how Claude Code handles it. The handling depends on what the field controls:

* If you set a Boolean key to a quoted `"true"` or `"false"`, the value counts as that Boolean. Instead of a warning, `/status` shows a notice asking you to remove the quotes.
* If `failIfUnavailable` is invalid, Claude Code drops the value rather than treating it as `true`, so an unreadable value never stops sessions from starting across your fleet.
* Claude Code treats every other invalid Boolean as the value that keeps the sandbox strictest until you fix it. A key that turns the sandbox or one of its restrictions on, such as `enabled` or `network.allowManagedDomainsOnly`, counts as `true`. A key that loosens it, such as `allowUnsandboxedCommands`, counts as `false`.
* In a list outside `credentials`, such as `excludedCommands` or `network.allowedDomains`, Claude Code drops an invalid entry and keeps the rest of the list. A list that isn't an array, or that has no valid entry, doesn't apply at all.
* While `network.deniedDomains` or any entry in it is invalid, Claude Code also withholds `network.allowedDomains`, so the managed allowlist grants nothing until you fix the deny list.
* While `filesystem.denyRead`, `filesystem.denyWrite`, or any entry in either is invalid, Claude Code also withholds both `filesystem.allowRead` and `filesystem.allowWrite` until you fix the deny list.
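
The rules above can be traced through one deliberately invalid block. This is a sketch with placeholder domains and a placeholder command pattern:

```json theme={null}
{
  "sandbox": {
    "enabled": "yes",
    "failIfUnavailable": "yes",
    "allowUnsandboxedCommands": "no",
    "excludedCommands": ["docker *", 7],
    "network": {
      "allowedDomains": ["example.com"],
      "deniedDomains": "blocked.example.com"
    }
  }
}
```

On v2.1.283 or later, `enabled` would count as `true`, `failIfUnavailable` would be dropped, `allowUnsandboxedCommands` would count as `false`, and `excludedCommands` would keep only its string entry. Because `deniedDomains` isn't an array, it wouldn't apply, and Claude Code would withhold `allowedDomains` as well.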

## Keys only a managed source can set

Claude Code reads the following keys only from a managed source; placing them in user or project settings files has no effect.

Some managed-only keys lock another key. For example, any level can set `sandbox.network.allowedDomains`, and `sandbox.network.allowManagedDomainsOnly` makes the sandbox honor only the managed value.
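
A minimal sketch of that pair, assuming placeholder domains that you replace with your own:

```json managed-settings.json theme={null}
{
  "sandbox": {
    "enabled": true,
    "network": {
      "allowedDomains": ["example.com", "packages.example.com"],
      "allowManagedDomainsOnly": true
    }
  }
}
```

With the lock set, domains that a developer adds to `allowedDomains` in user or project settings shouldn't widen the sandbox's network allowlist.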

The table covers the permission, plugin, and delivery controls. For any key not listed here, the Scope column of the [settings reference](/docs/en/settings-reference#all-settings) index says whether it's managed-only.

| Setting | Description |
| :- | :- |
| [`allowAllClaudeAiMcps`](/docs/en/settings-reference#allowallclaudeaimcps) | Load the claude.ai connectors Claude Code fetches itself alongside a deployed `managed-mcp.json` instead of suppressing them |
| [`allowedChannelPlugins`](/docs/en/settings-reference#allowedchannelplugins) | Allowlist of channel plugins that may push messages. Replaces the default Anthropic allowlist when set. Requires `channelsEnabled: true`. See [Restrict which channel plugins can run](/docs/en/channels#restrict-which-channel-plugins-can-run) |
| [`allowManagedHooksOnly`](/docs/en/settings-reference#allowmanagedhooksonly) | When `true`, restricts which hooks run; see [what runs under `allowManagedHooksOnly`](/docs/en/settings-reference#what-runs-under-allowmanagedhooksonly) for the full effect list |
| [`allowManagedMcpServersOnly`](/docs/en/settings-reference#allowmanagedmcpserversonly) | When `true`, only `allowedMcpServers` from managed settings are respected. See [Keys read from every admin source](#keys-read-from-every-admin-source) for which managed sources can set it, and [Managed MCP configuration](/docs/en/managed-mcp) |
| [`allowManagedPermissionRulesOnly`](/docs/en/settings-reference#allowmanagedpermissionrulesonly) | Limits which permission rules from developers' settings apply |
| [`blockedMarketplaces`](/docs/en/settings-reference#blockedmarketplaces) | Blocklist of marketplace sources. See [managed marketplace restrictions](/docs/en/plugins/org#restrict-what-users-can-install) |
| [`channelsEnabled`](/docs/en/settings-reference#channelsenabled) | Allow [channels](/docs/en/channels) for the organization. See [enterprise controls](/docs/en/channels#enterprise-controls) for the default on each plan |
| [`disableCommandPluginSources`](/docs/en/settings-reference#disablecommandpluginsources) | When `true`, blocks [`command` plugin sources](/docs/en/plugins/marketplace-reference#command-plugin-source). Also blocks marketplace [`headersHelper` commands](/docs/en/plugins/host-marketplace#authenticate-archive-downloads), except for a marketplace that managed settings themselves declare. When unset, follows `allowManagedHooksOnly`. Requires Claude Code v2.1.229 or later, and the `headersHelper` block requires v2.1.238 or later |
| [`disableDirectMcpSkills`](/docs/en/settings-reference#disabledirectmcpskills) | Controls [skills from MCP servers other than claude.ai connectors](/docs/en/mcp#turn-on-skills-for-an-organization). Set to `false` to turn them on for Team and Enterprise plans or a [cloud provider](/docs/en/mcp#mcp-skills-on-cloud-providers), or to `true` to turn them off. Skills from MCP servers require Claude Code v2.1.331 or later, or v2.1.347 or later on a cloud provider |
| [`disableSideloadFlags`](/docs/en/settings-reference#disablesideloadflags) | Reject the `--plugin-dir`, `--plugin-url`, `--agents`, and `--mcp-config` flags at startup. In cloud sessions, Claude Code instead starts the session and ignores the server-delivered `--mcp-config` servers, with some exceptions; see the [`disableSideloadFlags` entry](/docs/en/settings-reference#disablesideloadflags). Requires Claude Code v2.1.193 or later |
| [`forceRemoteSettingsRefresh`](/docs/en/settings-reference#forceremotesettingsrefresh) | When `true`, a session that fetches server-managed settings waits for a fresh fetch at startup and exits if the fetch fails. See [fail-closed enforcement](/docs/en/server-managed-settings#enforce-fail-closed-startup) |
| [`managedMcpServers`](/docs/en/settings-reference#managedmcpservers) | Remote MCP servers provided to every user alongside their own. It provides servers rather than locking anything down. See [Provide servers through managed settings](/docs/en/managed-mcp#provide-servers-through-managed-settings). Requires Claude Code v2.1.259 or later |
| [`managedSourcesBehavior`](/docs/en/settings-reference#managedsourcesbehavior) | Whether Claude Code applies one managed source or [composes every one of them](#compose-every-managed-source) |
| [`parentSettingsBehavior`](/docs/en/settings-reference#parentsettingsbehavior) | Whether host-supplied parent settings merge under the managed policy |
| [`pluginSuggestionMarketplaces`](/docs/en/settings-reference#pluginsuggestionmarketplaces) | Marketplaces whose plugins Claude Code may suggest to users in the terminal |
| [`pluginTrustMessage`](/docs/en/settings-reference#plugintrustmessage) | Custom message appended to the plugin trust warning |
| [`policyHelper`](/docs/en/settings-reference#policyhelper) | Executable that computes managed settings at startup; see [Compute managed settings with a policy helper](/docs/en/settings-reference#policyhelper) |
| [`sandbox.filesystem.allowManagedReadPathsOnly`](/docs/en/settings-reference#sandbox-filesystem-allowmanagedreadpathsonly) | When `true`, only `filesystem.allowRead` paths from managed settings are respected. `denyRead` still merges from all sources |
| [`sandbox.network.allowManagedDomainsOnly`](/docs/en/settings-reference#sandbox-network-allowmanageddomainsonly) | Honor only managed allow entries, such as `allowedDomains` and `WebFetch(domain:...)` allow rules, in the sandbox's network allowlist; block other domains for sandboxed commands automatically |
| [`strictKnownMarketplaces`](/docs/en/settings-reference#strictknownmarketplaces) | Controls which plugin marketplace sources users can add and install plugins from. See [managed marketplace restrictions](/docs/en/plugins/org#restrict-what-users-can-install) |
| [`strictPluginOnlyCustomization`](/docs/en/settings-reference#strictpluginonlycustomization) | Block skills, agents, hooks, and MCP servers from user and project sources; `true` locks all four, an array names which |
| [`wslInheritsWindowsSettings`](/docs/en/settings-reference#wslinheritswindowssettings) | When set in the HKLM registry or a file under `C:\Program Files\ClaudeCode`, have Claude Code on WSL read the managed settings you deploy on Windows |
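
As a sketch, several keys from the table can work together to limit hooks, sideloaded plugins, and user customization. The surface names in the array, the Boolean value for `disableSideloadFlags`, and the message text are assumptions, so confirm them in the settings reference:

```json managed-settings.json theme={null}
{
  "allowManagedHooksOnly": true,
  "disableSideloadFlags": true,
  "strictPluginOnlyCustomization": ["skills", "hooks"],
  "pluginTrustMessage": "Install only plugins that your platform team has reviewed."
}
```

This file leaves `disableCommandPluginSources` unset, so that key follows `allowManagedHooksOnly` and `command` plugin sources should be blocked too.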

> [!NOTE]
>
> On Team and Enterprise plans, an Owner enables or disables [Remote Control](/docs/en/remote-control) and [cloud sessions](/docs/en/claude-code-on-the-web) organization-wide in [Claude Code admin settings](https://claude.ai/admin-settings/claude-code). When an Owner turns Remote Control off, already-connected sessions that run Claude Code v2.1.286 or later disconnect too. Each one disconnects the next time it refreshes your organization's policy, about once an hour. For what happens in those sessions, see [`Remote Control was turned off by your organization's policy`](/docs/en/remote-control#remote-control-was-turned-off-by-your-organizations-policy).
>
> You can also disable Remote Control per device with the [`disableRemoteControl`](/docs/en/settings-reference#disableremotecontrol) setting. Cloud sessions have no per-device managed settings key.
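
A minimal sketch of the per-device setting, assuming the key takes a Boolean at the top level of the file:

```json managed-settings.json theme={null}
{
  "disableRemoteControl": true
}
```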

To check whether your organization's Remote Control setting reached a given machine, run `claude doctor` there. On Claude Code v2.1.261 or later, the `Organization policy` line says where Claude Code loaded the policy from or why it didn't load. In a running session, `/status` shows the same line when the policy didn't load.

## Turn telemetry off for your organization

By default, Claude Code sends operational [telemetry](/docs/en/data-usage#telemetry-services) to Anthropic from sessions that use the Anthropic API, whether directly, through an LLM gateway, or through a custom `ANTHROPIC_BASE_URL`. [Default behaviors by API provider](/docs/en/data-usage#default-behaviors-by-api-provider) says which providers send it. To turn it off for every developer without relying on each person's shell, deliver `DISABLE_TELEMETRY` through the `env` block of your managed settings. This example sets it for everyone the policy reaches:

```json theme={null}
{
  "env": {
    "DISABLE_TELEMETRY": "1"
  }
}
```

Claude Code applies a value of `1` without showing the user the [approval dialog](/docs/en/server-managed-settings#environment-variables-and-the-approval-dialog).

If you turn telemetry off, Claude Code stops sending the usage data that feeds your organization's [analytics dashboard](/docs/en/analytics) for the developers the policy reaches. The variable also turns off [feature-flag fetching](/docs/en/env-vars#features-that-need-feature-flag-fetching) for those developers. For Remote Control, see the [Remote Control requirements](/docs/en/remote-control#requirements).

> [!WARNING]
>
> If you set `DISABLE_TELEMETRY` only in server-managed settings, [sessions that skip them](/docs/en/server-managed-settings#platform-availability) can keep sending telemetry, such as when developers set a custom `ANTHROPIC_BASE_URL` in their shell or user settings. To turn telemetry off on developers' machines, also deliver `DISABLE_TELEMETRY` through [MDM or a managed settings file](#choose-a-delivery-mechanism).

[Where and when a policy applies](#where-and-when-a-policy-applies) says which delivery mechanism reaches each surface, and [Platform availability](/docs/en/server-managed-settings#platform-availability) says which sessions skip the server-managed settings fetch.

If your organization uses customer-managed encryption keys and routes Claude Code through a gateway, [Configure proxies and gateways](/docs/en/third-party-integrations#configure-proxies-and-gateways) says why those sessions need this variable.

## See also

* [Set up Claude Code for your organization](/docs/en/admin-setup): decide what to enforce and how
* [Server-managed settings](/docs/en/server-managed-settings): deliver policy from the claude.ai console or a gateway
* [Managed MCP configuration](/docs/en/managed-mcp): control which MCP servers developers can use
* [All settings](/docs/en/settings-reference): every key, with whether a managed source can set it
* [Example settings files](/docs/en/settings-example#an-organizations-managed-settings): a complete `managed-settings.json` showing the shape of the managed keys