# Claude Code on Microsoft Foundry
Source: https://code.claude.com/docs/en/microsoft-foundry

Learn how to set up, configure, and troubleshoot Claude Code on Microsoft Foundry.

This page covers setting up Microsoft Foundry for the Claude Code CLI.

> [!NOTE]
>
> To use Microsoft Foundry in the **Code** tab of the Claude Desktop app, you or your administrator configures the app:
>
> * **Your organization installed the app**: ask your administrator to [configure it for Microsoft Foundry](https://claude.com/docs/third-party/claude-desktop/foundry)
> * **You install the app yourself**: follow the [single-machine setup steps](https://claude.com/docs/third-party/claude-desktop/installation#single-machine-setup) and enter the [connection and model values for Microsoft Foundry](https://claude.com/docs/third-party/claude-desktop/foundry#configure-the-app)

## Prerequisites

Before configuring Claude Code with Microsoft Foundry, ensure you have:

* An Azure subscription with access to Microsoft Foundry
* RBAC permissions to create Microsoft Foundry resources and deployments
* The Azure CLI installed and configured (optional; needed only if you have no other way to obtain credentials)

> [!NOTE]
>
> If you are deploying Claude Code to multiple users, [pin your model versions](#4-pin-model-versions) before rolling out.

## Setup

### 1. Provision Microsoft Foundry resource

First, create a Microsoft Foundry resource and its Claude deployments in Azure:

1. Go to the [Microsoft Foundry portal](https://ai.azure.com/)
2. [Create a new resource](https://platform.claude.com/docs/en/build-with-claude/claude-in-microsoft-foundry#provisioning-foundry-resources), noting your resource name
3. [Create deployments](https://platform.claude.com/docs/en/build-with-claude/claude-in-microsoft-foundry#creating-foundry-deployments) for the following Claude models. Note the deployment name you give each one, because you'll set these names as the model variables in step 4:

   * Claude Opus
   * Claude Sonnet
   * Claude Haiku

   When you configure a deployment, you also choose its [hosting option](https://platform.claude.com/docs/en/build-with-claude/claude-in-microsoft-foundry#hosting-options), which determines whether inference runs on Azure or on Anthropic infrastructure.

### 2. Configure Azure credentials

Claude Code supports three authentication methods for Microsoft Foundry. Choose the method that best fits your security requirements:

* [API key](#use-an-api-key): you copy a key from the Microsoft Foundry portal and set it as `ANTHROPIC_FOUNDRY_API_KEY`
* [Microsoft Entra ID](#use-microsoft-entra-id): Claude Code gets tokens through the Azure SDK default credential chain, for example from an `az login` session, so there's no API key to store
* [Bearer token](#use-a-bearer-token): another process obtains a Microsoft Entra ID access token and you pass it in `ANTHROPIC_FOUNDRY_AUTH_TOKEN`

> [!NOTE]
>
> When using Microsoft Foundry, the `/logout` command is unavailable since authentication is handled through Azure credentials.

#### Use an API key

Copy a key from the Microsoft Foundry portal, then set it as an environment variable:

1. Go to your resource in the Microsoft Foundry portal
2. Open the **Endpoints and keys** section
3. Copy the **API Key** value
4. Set the environment variable, replacing `your-azure-api-key` with the key you copied:

> [tab] Bash or Zsh
>
> ```bash theme={null}
> export ANTHROPIC_FOUNDRY_API_KEY=your-azure-api-key
> ```

> [tab] PowerShell
>
> ```powershell theme={null}
> $env:ANTHROPIC_FOUNDRY_API_KEY = "your-azure-api-key"
> ```

#### Use Microsoft Entra ID

Leave `ANTHROPIC_FOUNDRY_API_KEY` and `ANTHROPIC_FOUNDRY_AUTH_TOKEN` unset. Claude Code then uses the Azure SDK [default credential chain](https://learn.microsoft.com/en-us/azure/developer/javascript/sdk/authentication/credential-chains#defaultazurecredential-overview).
The chain covers both local and remote workloads by trying credential sources in order, such as environment variables, a managed identity, and an Azure CLI session.

On a local machine, sign in with the Azure CLI:

```bash theme={null}
az login
```

For the roles your identity needs, see [Azure RBAC configuration](#azure-rbac-configuration).
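
A key or token left over in your shell keeps Claude Code from using the credential chain. This minimal sketch clears both variables and checks for an Azure CLI sign-in. It assumes the Azure CLI is your credential source, and `use_entra_id` is a hypothetical helper name:

```bash
# Hypothetical helper. Assumption: the Azure CLI provides your credentials.
use_entra_id() {
  # Clear both variables so the default credential chain is used
  unset ANTHROPIC_FOUNDRY_API_KEY ANTHROPIC_FOUNDRY_AUTH_TOKEN

  # `az account show` fails when no account is signed in
  if ! az account show >/dev/null 2>&1; then
    echo "No Azure CLI session found; run: az login" >&2
    return 1
  fi
}

# Usage: use_entra_id && claude
```

The check only confirms that an account is signed in. It doesn't confirm that the account has access to your resource.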

#### Use a bearer token

Claude Code sends the value of `ANTHROPIC_FOUNDRY_AUTH_TOKEN` on every request as the `Authorization: Bearer` header. Use this option when another process, such as a host application or a sign-in script, has already obtained an access token for you.
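
As one possible sign-in script, this sketch requests a token from the Azure CLI and exports it. The token audience in `FOUNDRY_TOKEN_RESOURCE` is `https://ai.azure.com`, and both that variable and `refresh_foundry_token` are hypothetical names:

```bash
FOUNDRY_TOKEN_RESOURCE="https://ai.azure.com"

# Hypothetical helper that fetches an Entra ID access token and exports it
refresh_foundry_token() {
  local token
  token=$(az account get-access-token \
    --resource "$FOUNDRY_TOKEN_RESOURCE" \
    --query accessToken --output tsv) || return 1
  export ANTHROPIC_FOUNDRY_AUTH_TOKEN="$token"
}

# Usage: refresh_foundry_token && claude
```

Microsoft Entra ID access tokens expire, so a script like this needs to run again before you start a later session.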

Set the variable to a bearer token that Microsoft Entra ID issued for your resource:

> [tab] Bash or Zsh
>
> ```bash theme={null}
> export ANTHROPIC_FOUNDRY_AUTH_TOKEN=your-entra-access-token
> ```

> [tab] PowerShell
>
> ```powershell theme={null}
> $env:ANTHROPIC_FOUNDRY_AUTH_TOKEN = "your-entra-access-token"
> ```

`ANTHROPIC_FOUNDRY_AUTH_TOKEN` takes precedence over `ANTHROPIC_FOUNDRY_API_KEY` and over the default credential chain.
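
To see which method your current shell would likely select, you can mirror that precedence locally. This is a sketch rather than Claude Code's own logic: `foundry_auth_method` and its output labels are hypothetical, and the helper treats an empty variable as unset:

```bash
# Hypothetical helper. This helper treats an empty variable as unset.
foundry_auth_method() {
  if [ -n "${ANTHROPIC_FOUNDRY_AUTH_TOKEN:-}" ]; then
    echo "bearer-token"          # highest precedence
  elif [ -n "${ANTHROPIC_FOUNDRY_API_KEY:-}" ]; then
    echo "api-key"               # used when no bearer token is set
  else
    echo "entra-default-chain"   # used when neither variable is set
  fi
}

foundry_auth_method
```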

### 3. Configure Claude Code

Set the following environment variables to enable Microsoft Foundry:

> [tab] Bash or Zsh
>
> ```bash theme={null}
> # Enable Microsoft Foundry integration
> export CLAUDE_CODE_USE_FOUNDRY=1
>
> # Azure resource name (replace {resource} with your resource name)
> export ANTHROPIC_FOUNDRY_RESOURCE={resource}
> # Or provide the full base URL:
> # export ANTHROPIC_FOUNDRY_BASE_URL=https://{resource}.services.ai.azure.com/anthropic
> ```

> [tab] PowerShell
>
> ```powershell theme={null}
> # Enable Microsoft Foundry integration
> $env:CLAUDE_CODE_USE_FOUNDRY = "1"
>
> # Azure resource name (replace {resource} with your resource name)
> $env:ANTHROPIC_FOUNDRY_RESOURCE = "{resource}"
> # Or provide the full base URL:
> # $env:ANTHROPIC_FOUNDRY_BASE_URL = "https://{resource}.services.ai.azure.com/anthropic"
> ```

Set `ANTHROPIC_FOUNDRY_RESOURCE` to the resource name alone, such as `my-resource`. Claude Code [refuses a URL or host name](/docs/en/errors#anthropic-foundry-resource-must-be-a-foundry-resource-name) when you send a message.
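
This sketch shows how a bare resource name maps to the base URL format above, and catches a URL or host name before you start a session. `foundry_base_url` is a hypothetical helper, and it checks the rule that Claude Code's error message states: 2-64 letters, digits and hyphens, not starting or ending with a hyphen:

```bash
# Hypothetical helper. A resource name is 2-64 letters, digits and hyphens,
# not starting or ending with a hyphen.
foundry_base_url() {
  if ! [[ "$1" =~ ^[A-Za-z0-9][A-Za-z0-9-]{0,62}[A-Za-z0-9]$ ]]; then
    echo "Expected a bare resource name, got: '$1'" >&2
    return 1
  fi
  # Substitute the name into the base URL format
  echo "https://$1.services.ai.azure.com/anthropic"
}

foundry_base_url my-resource
# https://my-resource.services.ai.azure.com/anthropic
```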

### 4. Pin model versions

> [!WARNING]
>
> Pin specific model versions for every deployment. Without pinning, model aliases such as `sonnet` and `opus` resolve to Claude Code's built-in default for Microsoft Foundry. That default can lag the newest release and may not yet be available in your account.
>
> When your resource has no deployment for the default, Claude Code switches to an older model or the request fails. A switch shows a message that starts with `Switched to <fallback> because <model> is not available`. When you create Azure deployments, select a specific model version rather than "auto-update to latest."

For each alias's default version on Microsoft Foundry, see [Model aliases](/docs/en/model-config#model-aliases).

For each model you [deployed](#1-provision-microsoft-foundry-resource), set the matching variable, such as `ANTHROPIC_DEFAULT_OPUS_MODEL` for an Opus model, to the deployment name.

This example uses deployments named after their model IDs:

> [tab] Bash or Zsh
>
> ```bash theme={null}
> export ANTHROPIC_DEFAULT_OPUS_MODEL='claude-opus-4-8'
> export ANTHROPIC_DEFAULT_SONNET_MODEL='claude-sonnet-5'
> export ANTHROPIC_DEFAULT_HAIKU_MODEL='claude-haiku-4-5'
> ```

> [tab] PowerShell
>
> ```powershell theme={null}
> $env:ANTHROPIC_DEFAULT_OPUS_MODEL = "claude-opus-4-8"
> $env:ANTHROPIC_DEFAULT_SONNET_MODEL = "claude-sonnet-5"
> $env:ANTHROPIC_DEFAULT_HAIKU_MODEL = "claude-haiku-4-5"
> ```

Background tasks such as session title generation use the small/fast model, normally a Haiku-class model. On Microsoft Foundry, Claude Code defaults this to the primary model because not every account has a Haiku deployment. To use Haiku for background tasks, set `ANTHROPIC_DEFAULT_HAIKU_MODEL` to a Haiku deployment that is available in your account, as shown above.
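
That fallback can be sketched as a default-value expansion. `background_model` is a hypothetical helper:

```bash
# Hypothetical helper.
# $1 = the primary model's deployment name
background_model() {
  echo "${ANTHROPIC_DEFAULT_HAIKU_MODEL:-$1}"
}

# Subshells keep these examples from changing your environment
(unset ANTHROPIC_DEFAULT_HAIKU_MODEL; background_model claude-sonnet-5)
# claude-sonnet-5
(export ANTHROPIC_DEFAULT_HAIKU_MODEL='claude-haiku-4-5'; background_model claude-sonnet-5)
# claude-haiku-4-5
```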

For current and legacy model IDs, see [Models overview](https://platform.claude.com/docs/en/about-claude/models/overview). See [Model configuration](/docs/en/model-config#pin-models-for-third-party-deployments) for the full list of environment variables.

[Prompt caching](/docs/en/prompt-caching) is enabled automatically with a 5-minute default cache TTL. You can request a 1-hour TTL instead, but cache writes with a 1-hour TTL are billed at a higher rate. To request it, set the following variable:

> [tab] Bash or Zsh
>
> ```bash theme={null}
> export ENABLE_PROMPT_CACHING_1H=1
> ```

> [tab] PowerShell
>
> ```powershell theme={null}
> $env:ENABLE_PROMPT_CACHING_1H = "1"
> ```

To set different TTLs for your main conversation and for the requests Claude Code makes outside it, [choose the TTL yourself](/docs/en/prompt-caching#choose-the-ttl-yourself).

### 5. Run Claude Code

With the environment variables set, start Claude Code from your project directory:

```bash theme={null}
claude
```

Claude Code reads `CLAUDE_CODE_USE_FOUNDRY` and the other Microsoft Foundry variables from the environment and connects to your Azure resource on the first prompt. Unlike Amazon Bedrock and Google Cloud's Agent Platform, Microsoft Foundry has no interactive setup wizard.
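
Because the connection happens on the first prompt, a small wrapper can catch missing variables earlier. This is a minimal sketch: `start_claude_foundry` is a hypothetical name, and it assumes you set these values in the shell environment:

```bash
# Hypothetical wrapper. Assumption: settings come from the shell environment.
start_claude_foundry() {
  if [ "${CLAUDE_CODE_USE_FOUNDRY:-}" != "1" ]; then
    echo "Set CLAUDE_CODE_USE_FOUNDRY=1" >&2
    return 1
  fi

  # Either the resource name or the full base URL identifies the endpoint
  if [ -z "${ANTHROPIC_FOUNDRY_RESOURCE:-}" ] && [ -z "${ANTHROPIC_FOUNDRY_BASE_URL:-}" ]; then
    echo "Set ANTHROPIC_FOUNDRY_RESOURCE or ANTHROPIC_FOUNDRY_BASE_URL" >&2
    return 1
  fi

  # Pass any arguments through unchanged
  claude "$@"
}

# Usage: start_claude_foundry
```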

To verify your setup, run `/status` inside Claude Code. The API provider line shows `Microsoft Foundry`, along with the resource name or base URL you configured.

## Azure RBAC configuration

If you authenticate with Microsoft Entra ID or a bearer token it issued, assign your identity the `Foundry User` or `Cognitive Services User` role on your Foundry resource. You might still see `Foundry User` under its previous name, `Azure AI User`.

If these roles don't meet your needs, see the [Microsoft Foundry RBAC documentation](https://learn.microsoft.com/en-us/azure/foundry/concepts/rbac-foundry) for custom roles.
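
As a sketch of assigning one of the built-in roles with the Azure CLI, this function grants `Cognitive Services User` to the signed-in user. It assumes your Foundry resource is visible through `az cognitiveservices account` and that you have permission to create role assignments. `assign_foundry_role` and `my-rg` are hypothetical names:

```bash
# Hypothetical helper. Assumption: the resource is a Cognitive Services account.
# $1 = resource name, $2 = resource group
assign_foundry_role() {
  local scope user_id

  # The resource's full ID limits the assignment to this one resource
  scope=$(az cognitiveservices account show \
    --name "$1" --resource-group "$2" \
    --query id --output tsv) || return 1

  # Object ID of the currently signed-in user
  user_id=$(az ad signed-in-user show --query id --output tsv) || return 1

  az role assignment create \
    --assignee "$user_id" \
    --role "Cognitive Services User" \
    --scope "$scope"
}

# Usage (my-rg is a hypothetical group): assign_foundry_role my-resource my-rg
```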

## 1M token context window

On Microsoft Foundry, Fable models, Sonnet 5 and later, Haiku 5.5, and Opus 4.7 and later run with the [1M token context window](https://platform.claude.com/docs/en/build-with-claude/context-windows#context-window-sizes-by-model) by default. For these models, you can leave the `[1m]` suffix off a deployment name that Claude Code can match to its model.

> [!NOTE]
>
> Claude Code reads the model from the deployment name in your model variables. Name each deployment with its model ID, such as `claude-opus-4-8`, or map the model to your deployment name with [`modelOverrides`](/docs/en/model-config#override-model-ids-per-version).

This `settings.json` entry tells Claude Code that a deployment named `team-opus-prod` serves Opus 4.8:

```json theme={null}
{
  "modelOverrides": {
    "claude-opus-4-8": "team-opus-prod"
  }
}
```

To keep a 200K window instead, set [`CLAUDE_CODE_DISABLE_1M_CONTEXT=1`](/docs/en/model-config#turn-off-1m-context).

If Claude Code can't match a deployment name to a model, it assumes a 1M window by default, so [set the real window](/docs/en/model-config#correct-the-window-for-a-gateway-or-custom-model-id) if your deployed model accepts less. Before v2.1.323, Claude Code assumed 200K by default, so on those versions append `[1m]` to the name in your model variables if the model accepts 1M.

Opus 4.6 and Sonnet 4.6 reach the 1M window when you append `[1m]` to the deployment name in `ANTHROPIC_DEFAULT_OPUS_MODEL` or `ANTHROPIC_DEFAULT_SONNET_MODEL`, as [Pin models for third-party deployments](/docs/en/model-config#pin-models-for-third-party-deployments) describes. Before v2.1.287, the Fable models and Opus 4.7 and later also needed that suffix on Microsoft Foundry and ran with a 200K window by default without it.
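
For example, a minimal sketch of the suffix, assuming deployments named `claude-opus-4-6` and `claude-sonnet-4-6` (substitute your own deployment names):

```bash
# Assumption: these deployment names exist in your resource.
# Single quotes keep the brackets literal.
export ANTHROPIC_DEFAULT_OPUS_MODEL='claude-opus-4-6[1m]'
export ANTHROPIC_DEFAULT_SONNET_MODEL='claude-sonnet-4-6[1m]'
```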

## Troubleshooting

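If you receive the error `Failed to get token from azureADTokenProvider: ChainedTokenCredential authentication failed`:

* Configure [Microsoft Entra ID](#use-microsoft-entra-id) credentials in the environment where Claude Code runs, for example with `az login`, or set `ANTHROPIC_FOUNDRY_API_KEY`.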

If requests fail with repeated connection errors on the first prompt:

* Check that `ANTHROPIC_FOUNDRY_RESOURCE` is set to your actual resource name rather than a placeholder. Claude Code builds the endpoint URL from this value, so an incorrect name points at a host that doesn't exist.
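
One way to test for both a leftover placeholder and a nonexistent host is sketched here. It assumes the `host` DNS utility is installed and that the endpoint follows the `{resource}.services.ai.azure.com` format. `check_foundry_host` is a hypothetical name:

```bash
# Hypothetical helper. Assumption: the `host` utility is available.
check_foundry_host() {
  local name="${ANTHROPIC_FOUNDRY_RESOURCE:-}"

  # An empty value or braces suggest the {resource} placeholder was never replaced
  case "$name" in
    "" | *"{"* | *"}"*)
      echo "Resource name is empty or still a placeholder" >&2
      return 1
      ;;
  esac

  # A failed lookup suggests a mistyped resource name
  if ! host "$name.services.ai.azure.com" >/dev/null 2>&1; then
    echo "Cannot resolve $name.services.ai.azure.com" >&2
    return 1
  fi
}

# Usage: check_foundry_host && claude
```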

These errors can mean the model name that Claude Code sent doesn't match a deployment in your Microsoft Foundry resource:

* `DeploymentNotFound`
* `There's an issue with the selected model`
* `The model <model> is not available on your foundry deployment`

To fix the mismatch, do one of the following:

* [Set](/docs/en/model-config#setting-your-model) or [pin](#4-pin-model-versions) your model to an existing deployment's name.
* [Create the missing deployment](#1-provision-microsoft-foundry-resource).
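
To find which pinned name is mismatched, you can compare your model variables against the resource's deployments. This sketch assumes your Claude deployments appear in `az cognitiveservices account deployment list`, and it ignores `modelOverrides`. `check_pinned_deployments` and `my-rg` are hypothetical names:

```bash
# Hypothetical helper. Assumption: this command lists your Claude deployments.
# $1 = resource name, $2 = resource group
check_pinned_deployments() {
  local deployments model rc=0

  # One deployment name per line
  deployments=$(az cognitiveservices account deployment list \
    --name "$1" --resource-group "$2" \
    --query "[].name" --output tsv) || return 1

  for model in "${ANTHROPIC_DEFAULT_OPUS_MODEL:-}" \
               "${ANTHROPIC_DEFAULT_SONNET_MODEL:-}" \
               "${ANTHROPIC_DEFAULT_HAIKU_MODEL:-}"; do
    [ -n "$model" ] || continue   # skip variables that aren't set
    model=${model%"[1m]"}         # drop the context suffix before comparing

    # -F matches literally and -x requires the whole line to match
    if ! printf '%s\n' "$deployments" | grep -Fxq -- "$model"; then
      echo "Missing deployment: $model"
      rc=1
    fi
  done
  return "$rc"
}

# Usage (my-rg is a hypothetical group): check_pinned_deployments my-resource my-rg
```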

If the API rejects requests with `The requested model is not available from any serving location permitted for this request`:

* Wherever you [set the model](/docs/en/model-config#setting-your-model) or [pinned it](#4-pin-model-versions), switch to a deployment of an earlier model version.

## Additional resources

* [Microsoft Foundry documentation](https://learn.microsoft.com/en-us/azure/ai-foundry/what-is-azure-ai-foundry)
* [Microsoft Foundry models](https://ai.azure.com/explore/models)
* [Microsoft Foundry pricing](https://azure.microsoft.com/en-us/pricing/details/ai-foundry/)