# Enterprise network configuration
Source: https://code.claude.com/docs/en/network-config

Configure Claude Code for enterprise environments with proxy servers, custom Certificate Authorities (CA), and mutual Transport Layer Security (mTLS) authentication.

Claude Code supports various enterprise network and security configurations through environment variables.

Set these environment variables before you launch Claude Code. Variables exported in your shell are read once at startup, so a running session doesn't pick up later changes to your shell environment.

> [!NOTE]
>
> You can also set these variables in [`settings.json`](/docs/en/settings), with [limits in cloud and Desktop sessions](#network-variables-in-cloud-and-claude-desktop-sessions).

When you [sign in to a remote MCP server](/docs/en/mcp#authenticate-with-remote-mcp-servers), Claude Code applies your [proxy](#proxy-configuration), [CA](#custom-ca-certificates), and [client certificate](#mtls-authentication) variables to the sign-in requests it sends. For [`claude mcp login`](/docs/en/mcp#authenticate-from-the-command-line), set the variables in your shell, `~/.claude/settings.json`, or a [managed settings file](/docs/en/managed-settings#deploy-a-managed-settings-file), not in project or local settings.

## Proxy configuration

To check that your proxy or gateway works with Anthropic's TLS certificates, see [Test for P-384 support](https://platform.claude.com/docs/en/api/errors#test-for-p-384-support).

### Environment variables

Claude Code respects standard proxy environment variables.

```bash theme={null}
# HTTPS proxy (recommended)
export HTTPS_PROXY=https://proxy.example.com:8080

# HTTP proxy (if HTTPS not available)
export HTTP_PROXY=http://proxy.example.com:8080

# Set NO_PROXY once, in one of these forms (a later export replaces an earlier one)
# Bypass the proxy for specific hosts, space-separated
export NO_PROXY="localhost 192.168.1.1 example.com .example.com"
# Bypass the proxy for specific hosts, comma-separated
export NO_PROXY="localhost,192.168.1.1,example.com,.example.com"
# Bypass the proxy for all requests
export NO_PROXY="*"
```

Lowercase variants also work, and Claude Code uses the first one that's set in the order `https_proxy`, `HTTPS_PROXY`, `http_proxy`, `HTTP_PROXY`.
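
To see which value that order selects in your shell, you can use a minimal sketch like this one. The `effective_proxy` helper is hypothetical.

```bash
# Hypothetical helper: print the first proxy variable that's set, in precedence order.
effective_proxy() {
  for name in https_proxy HTTPS_PROXY http_proxy HTTP_PROXY; do
    if value=$(printenv "$name"); then
      printf '%s\n' "$value"
      return 0
    fi
  done
  echo "no proxy variable set"
}

effective_proxy
```

A leftover lowercase `https_proxy` wins over a newly exported `HTTPS_PROXY`, so check for one if the printed address isn't the one you expect.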

Claude Code never sends its WebSocket connections to `localhost`, `::1`, or `127.0.0.0/8` through the proxy, so you don't need a loopback entry in `NO_PROXY` for them.

> [!NOTE]
>
> Claude Code does not support SOCKS proxies.

To send gRPC [telemetry](/docs/en/monitoring-usage) through a proxy that accepts `http://` connections, also set these lowercase variables, because on macOS and Linux the gRPC exporter ignores the uppercase ones:

* `https_proxy`: your proxy's `http://` URL, which Claude Code's other requests then use too
* `no_proxy`: every host in your `NO_PROXY` list, separated by commas, with no spaces, ports, or `*`
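
One way to derive `no_proxy` from an existing `NO_PROXY` list is sketched here. The `to_grpc_no_proxy` helper and the host names are hypothetical, and stripping a leading `*` from an entry (rather than dropping the entry) is an assumption.

```bash
# Hypothetical helper: rewrite a NO_PROXY list with commas only, no ports, and no "*".
to_grpc_no_proxy() {
  # One entry per line; strip a leading "*" (assumption), strip a trailing :port
  # from entries with a single colon (so ::1 is kept), drop empty lines, then join.
  printf '%s\n' "$1" | tr ', ' '\n\n' |
    sed -e 's/^\*//' -e 's/^\([^:]*\):[0-9][0-9]*$/\1/' -e '/^$/d' |
    paste -s -d , -
}

# Placeholder values
export NO_PROXY="localhost 192.168.1.1 git.example.com:8443 .example.com"
export https_proxy=http://proxy.example.com:8080
no_proxy="$(to_grpc_no_proxy "$NO_PROXY")"
export no_proxy

echo "$no_proxy"  # localhost,192.168.1.1,git.example.com,.example.com
```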

### Basic authentication

If your proxy requires basic authentication, include credentials in the proxy URL:

```bash theme={null}
export HTTPS_PROXY=http://username:password@proxy.example.com:8080
```

> [!WARNING]
>
> Avoid hardcoding passwords in scripts. Use environment variables or secure credential storage instead.

For proxies requiring advanced authentication (NTLM, Kerberos, etc.), consider using an [LLM gateway](/docs/en/llm-gateway) service that supports your authentication method.

### Set a proxy or `NO_PROXY` for Claude Desktop local sessions

To set proxy variables for your organization's [local Code tab sessions](/docs/en/desktop#environment-configuration), add them to the `env` block of Claude Code's managed settings [deployed through MDM or as a file](/docs/en/managed-settings#where-each-mechanism-stores-the-policy). Developers need Claude Desktop v1.44121.0 or later.

> [!WARNING]
>
> If a computer has no Claude Code managed settings yet, also set the [`parentSettingsBehavior`](/docs/en/settings-reference#parentsettingsbehavior) key to `"merge"`, so [the policy that Desktop passes to sessions](/docs/en/managed-settings#let-an-embedding-host-add-policy) still applies.
>
> On Windows, if you create a managed settings file, developers also lose WSL sessions until you [allow them](/docs/en/admin-setup#wsl-sessions-in-claude-code-desktop).

By default, Desktop reads its own proxy settings, such as the operating system's or a proxy auto-config (PAC) file. Desktop passes one address to local sessions: the HTTP or HTTPS proxy, if any, for the host that they send model requests to. Claude Code's requests to hosts outside the `NO_PROXY` list go through that proxy, but [gRPC telemetry](#environment-variables) can connect directly.

To change the proxy settings that Desktop passes, deploy one of these sets of variables:

* **To bypass that proxy for some hosts**: `NO_PROXY` alone
* **To change the proxy address**: `HTTPS_PROXY`, `HTTP_PROXY`, and `NO_PROXY`

In the `NO_PROXY` variable, list every host that must bypass the proxy, such as the hosts your PAC file connects to directly. If you deploy a proxy address, keep `localhost`, `127.0.0.1`, `::1`, and `.local` in the list so that local requests, such as those to an MCP server at `http://localhost`, bypass the proxy.

This example changes the proxy address and lets requests to `git.example.com` bypass it:

```json theme={null}
{
  "env": {
    "HTTPS_PROXY": "http://proxy.example.com:8080",
    "HTTP_PROXY": "http://proxy.example.com:8080",
    "NO_PROXY": "localhost,127.0.0.1,::1,.local,git.example.com"
  }
}
```

To apply a change, have developers quit and reopen Claude Desktop, then start a new local session.

To confirm that Desktop read your variables, search the `main.log` file in [a zip file of Desktop's logs](/docs/en/desktop-ssh-troubleshooting#get-claude-desktops-logs) for `env from Claude Code managed settings`. That log line lists your variables' names after the word `set`. If you don't find the line, check [Desktop's version](/docs/en/desktop#check-your-version) and that [your policy reached the computer](/docs/en/managed-settings#check-that-a-policy-is-in-force).
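
On macOS or Linux, that search can be sketched as follows. The helper name and the `desktop-logs` paths are hypothetical, and the sketch makes no assumption about where `main.log` sits inside the archive.

```bash
# Hypothetical helper: search every main.log under an extracted log directory.
find_managed_env_line() {
  find "$1" -name main.log -exec grep -HF 'env from Claude Code managed settings' {} +
}

# Usage, with placeholder names:
#   unzip desktop-logs.zip -d desktop-logs
#   find_managed_env_line desktop-logs
```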

## CA certificate store

By default, Claude Code trusts both its bundled Mozilla CA certificates and your operating system's certificate store. If you connect through a TLS-inspection proxy, install its root certificate in the OS trust store.
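
The install step depends on the operating system. This sketch covers three common cases with each platform's standard tools. The `install_root_ca` helper, the platform labels, and the `corp-root` file name are hypothetical, and it assumes a PEM-encoded certificate and `sudo` access.

```bash
# Hypothetical helper: add a PEM root certificate to the OS trust store.
install_root_ca() {
  platform="$1"
  cert="$2"
  case "$platform" in
    debian)  # Debian and Ubuntu read files ending in .crt from this directory
      sudo cp "$cert" /usr/local/share/ca-certificates/corp-root.crt &&
        sudo update-ca-certificates ;;
    rhel)    # RHEL and Fedora
      sudo cp "$cert" /etc/pki/ca-trust/source/anchors/corp-root.pem &&
        sudo update-ca-trust extract ;;
    macos)   # Trust the certificate as a root in the System keychain
      sudo security add-trusted-cert -d -r trustRoot \
        -k /Library/Keychains/System.keychain "$cert" ;;
    *)
      echo "unknown platform: $platform" >&2
      return 1 ;;
  esac
}

# Usage: install_root_ca debian /path/to/proxy-root.pem
```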

`CLAUDE_CODE_CERT_STORE` accepts a comma-separated list of sources. Recognized values are `bundled` for the Mozilla CA set shipped with Claude Code and `system` for the operating system trust store. The default is `bundled,system`.

To trust only the bundled Mozilla CA set:

```bash theme={null}
export CLAUDE_CODE_CERT_STORE=bundled
```

To trust the OS certificate store instead of the bundled set:

```bash theme={null}
export CLAUDE_CODE_CERT_STORE=system
```

Claude Code uses the bundled set if the OS store has no usable certificates at all.

> [!NOTE]
>
> For terminal sessions, you can also set `CLAUDE_CODE_CERT_STORE` in the `env` block of `~/.claude/settings.json`.

## Custom CA certificates

If your environment uses a custom CA, configure Claude Code to trust it directly:

```bash theme={null}
export NODE_EXTRA_CA_CERTS=/path/to/ca-cert.pem
```

If you see either of these warnings, Claude Code couldn't load the `NODE_EXTRA_CA_CERTS` file as a whole, and connections that need a certificate it skipped can fail:

* `Claude Code used only the certificates that it could read in full from the NODE_EXTRA_CA_CERTS file`
* `Claude Code ignored all of the NODE_EXTRA_CA_CERTS file: it holds no certificate that Claude Code can read`

The full text of each warning says how to fix the file. A skipped certificate that's also in the [CA certificate store](#ca-certificate-store) still works.
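
To look for a damaged entry yourself, you can split the file and parse each certificate separately. This sketch assumes `openssl` is installed and uses it as a stand-in parser, so its verdict may not match Claude Code's in every case. The `check_ca_bundle` helper is hypothetical.

```bash
# Hypothetical helper: report whether openssl can parse each certificate in a PEM bundle.
check_ca_bundle() {
  dir="$(mktemp -d)"
  status=0
  # Start a new numbered file at every BEGIN CERTIFICATE line
  awk -v dir="$dir" '
    /-----BEGIN CERTIFICATE-----/ { if (out) close(out); out = sprintf("%s/%04d.pem", dir, ++n) }
    out { print > out }
  ' "$1"
  for cert in "$dir"/*.pem; do
    if [ ! -e "$cert" ]; then
      echo "no certificates found"
      status=1
    elif openssl x509 -in "$cert" -noout 2>/dev/null; then
      echo "certificate $(basename "$cert" .pem): ok"
    else
      echo "certificate $(basename "$cert" .pem): unreadable"
      status=1
    fi
  done
  rm -rf "$dir"
  return "$status"
}

# Usage: check_ca_bundle "$NODE_EXTRA_CA_CERTS"
```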

## mTLS authentication

If your environment requires client certificate authentication, set these variables:

```bash theme={null}
# Client certificate for authentication
export CLAUDE_CODE_CLIENT_CERT=/path/to/client-cert.pem

# Client private key
export CLAUDE_CODE_CLIENT_KEY=/path/to/client-key.pem

# Optional: Passphrase for encrypted private key
export CLAUDE_CODE_CLIENT_KEY_PASSPHRASE="your-passphrase"
```

Claude Code reads the certificate and key files at startup and re-reads them each time it applies settings, such as when your organization changes the `env` block in [managed settings](/docs/en/server-managed-settings) mid-session.

To rotate the certificate and key, replace the files at the same paths. Claude Code picks up the replacement in a running session without a restart. When an API request fails with a connection-level error, such as a connection reset or a TLS handshake error, it re-reads both files and retries the request with the new pair. Before v2.1.232, Claude Code didn't re-read on connection errors, so it kept the pair it had already loaded until it next applied settings or you restarted.

Claude Code re-reads the files in response to failed requests, not by watching them for changes:

* **Timing**: Claude Code does nothing at the moment you replace the files. It presents the new pair on the retry after a qualifying failure, or on the next request after it applies settings, whichever comes first.
* **Gateway rejections**: if your gateway refuses the old certificate by resetting the connection or rejecting the TLS handshake, Claude Code re-reads the certificate and key files. If requests keep failing with an HTTP error after you replace the files, restart Claude Code to load the new certificate and key.
* **Half-written rotations**: if Claude Code re-reads the files mid-rotation and finds, for example, a certificate and key that don't match, it keeps the previous pair and re-reads on the next failure.
* **OTLP telemetry exporters**: Claude Code keeps the certificate the [exporters](/docs/en/monitoring-usage#mtls-authentication) loaded at first use, so restart Claude Code for a rotated certificate to reach your telemetry collector.
* **Turn the reload off**: set [`CLAUDE_CODE_DISABLE_MTLS_RELOAD_ON_STALE_CONNECTION=1`](/docs/en/env-vars#variables) to turn off the connection-error re-read. Claude Code then picks up rotated files only when it next applies settings or at the next startup.

To confirm Claude Code picked up a rotation, [start the session with debug logging](#verify-your-configuration) and look for `Stale connection — reloaded rotated mTLS client material` in the log. Claude Code doesn't log this line when it picks up the rotation while applying settings instead, so a missing line alone doesn't mean the rotation failed.

Replace the files before the current pair expires so Claude Code doesn't load an already-expired pair at the next startup.
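
A rotation script might check the new pair before it touches the live paths, as in this sketch. It assumes `openssl` is installed and that both `CLAUDE_CODE_CLIENT_*` path variables are set; `openssl` prompts for a passphrase if the key is encrypted. The `rotate_mtls_pair` helper is hypothetical.

```bash
# Hypothetical helper: validate a new certificate and key, then replace the live files.
# The body runs in a subshell so umask and exit don't affect the calling shell.
rotate_mtls_pair() (
  new_cert="$1"
  new_key="$2"

  # The pair matches when both files yield the same public key
  cert_pub="$(openssl x509 -in "$new_cert" -noout -pubkey)" || exit 1
  key_pub="$(openssl pkey -in "$new_key" -pubout)" || exit 1
  if [ "$cert_pub" != "$key_pub" ]; then
    echo "certificate and key don't match" >&2
    exit 1
  fi

  # -checkend 0 fails when the certificate has already expired
  if ! openssl x509 -in "$new_cert" -noout -checkend 0 >/dev/null; then
    echo "certificate has expired" >&2
    exit 1
  fi

  # Stage owner-only copies next to the targets, then rename them into place
  umask 077
  cp "$new_cert" "${CLAUDE_CODE_CLIENT_CERT}.new" || exit 1
  cp "$new_key" "${CLAUDE_CODE_CLIENT_KEY}.new" || exit 1
  mv "${CLAUDE_CODE_CLIENT_CERT}.new" "$CLAUDE_CODE_CLIENT_CERT" || exit 1
  mv "${CLAUDE_CODE_CLIENT_KEY}.new" "$CLAUDE_CODE_CLIENT_KEY"
)

# Usage: rotate_mtls_pair /path/to/new-cert.pem /path/to/new-key.pem
```

Renaming within the same directory avoids exposing a partly written file. The two renames are still separate steps, so a brief mismatch is possible, which Claude Code handles by keeping the previous pair.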

## Network variables in cloud and Claude Desktop sessions

Wherever you start an Anthropic-hosted [cloud session](/docs/en/claude-code-on-the-web), Claude Code ignores the [proxy variables](#environment-variables) and the following variables when they come from a settings file `env` block:

* `CLAUDE_CODE_CLIENT_CERT`
* `CLAUDE_CODE_CLIENT_KEY`
* `CLAUDE_CODE_CLIENT_KEY_PASSPHRASE`
* `NODE_EXTRA_CA_CERTS`
* `NODE_TLS_REJECT_UNAUTHORIZED`
* `CLAUDE_CODE_OAUTH_SCOPES`

In [Claude Desktop](/docs/en/desktop), set the [proxy variables](#environment-variables) and the listed `CLAUDE_CODE_CLIENT_*` and `NODE_*` TLS variables in the settings for your session type:

* **Local, SSH, or WSL Code tab session signed in through claude.ai**: any settings file
* **Code tab on a [third-party provider](/docs/en/third-party-integrations)**: [managed settings](/docs/en/managed-settings) or `~/.claude/settings.json`, with Claude Code v2.1.217 or later
* **Cowork on your machine**: [managed settings](/docs/en/managed-settings#where-and-when-a-policy-applies), with Claude Code v2.1.217 or later

If Desktop starts a session with an environment that already sets a proxy or TLS variable, Claude Code [can ignore that variable's value in any settings file](/docs/en/settings-reference#how-env-values-interact-with-your-shell). To use your own proxy or certificate value in a local session, [add it to a saved local environment](/docs/en/desktop#set-environment-variables-for-local-sessions).

> [!NOTE]
>
> If your organization [deploys a proxy variable](#set-a-proxy-or-no_proxy-for-claude-desktop-local-sessions) that you also add to a saved local environment, local sessions use your organization's value.

When the app manages the provider connection, such as for a third-party provider or Cowork on your machine, Claude Code ignores the proxy and TLS variables in repository settings.

> [!NOTE]
>
> Before you deploy managed settings, check [how to keep the restrictions Claude Desktop passes to its sessions](/docs/en/managed-settings#let-an-embedding-host-add-policy).

## Verify your configuration

A wrong proxy address or a bad certificate path usually surfaces as a [connection or certificate error](/docs/en/errors#network-and-connection-errors) on a later request. When Claude Code can't parse a proxy URL from your shell or `~/.claude/settings.json`, it stops at launch with an error naming the variable to fix.

With Claude Code v2.1.327 or later, some launches proceed even when the `HTTPS_PROXY` value lacks `http://`. This applies when neither standard input nor standard output is a terminal, as when Claude Desktop, an SDK, or cron starts Claude Code. Write the proxy value as a complete URL, such as `http://proxy.example.com:8080`, even if a plain `host:port` works in some of your sessions.
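
If a script receives the proxy address from elsewhere, it can normalize the value before exporting it. The `normalize_proxy_url` helper in this sketch is hypothetical, and it assumes a bare `host:port` refers to a proxy that accepts `http://` connections.

```bash
# Hypothetical helper: print a complete proxy URL, or fail for an unsupported scheme.
normalize_proxy_url() {
  case "$1" in
    http://*|https://*) printf '%s\n' "$1" ;;
    *://*)              echo "unsupported proxy scheme: $1" >&2; return 1 ;;  # for example SOCKS
    *)                  printf 'http://%s\n' "$1" ;;  # assumption: plain HTTP proxy
  esac
}

normalize_proxy_url proxy.example.com:8080  # http://proxy.example.com:8080
```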

To confirm your configuration loaded before you send a request, start Claude Code with debug logging:

```bash theme={null}
claude --debug
```

Debug output goes to `~/.claude/debug/<session-id>.txt` rather than the terminal, or to a path you set with `--debug-file <path>`. In the log, look for the lines that confirm each file loaded:

```text theme={null}
CA certs: Appended extra certificates from NODE_EXTRA_CA_CERTS (/etc/ssl/certs/corp-ca.pem)
mTLS: Loaded client certificate from CLAUDE_CODE_CLIENT_CERT
mTLS: Loaded client key from CLAUDE_CODE_CLIENT_KEY
```

If Claude Code can't read one of these files, the log shows a `Failed to read` or `Failed to load` line with the reason instead.
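
You can script that check with a sketch like this, which searches a debug log for the messages above. The `check_tls_log` helper and the log path are hypothetical, and a `missing` result is expected for any variable you haven't set.

```bash
# Hypothetical helper: report which load messages appear, then print any failure lines.
check_tls_log() {
  for message in \
    'Appended extra certificates from NODE_EXTRA_CA_CERTS' \
    'Loaded client certificate from CLAUDE_CODE_CLIENT_CERT' \
    'Loaded client key from CLAUDE_CODE_CLIENT_KEY'; do
    if grep -qF "$message" "$1"; then
      echo "found: $message"
    else
      echo "missing: $message"
    fi
  done
  # No match here is the good outcome, so don't treat it as an error
  grep -E 'Failed to (read|load)' "$1" || true
}

# Usage, with a placeholder path:
#   claude --debug --debug-file /tmp/claude-debug.txt
#   check_tls_log /tmp/claude-debug.txt
```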

You can also run `/status` in an interactive session and check these rows:

* **Proxy**: shows the active proxy URL, and marks a value it can't parse as invalid and ignored.
* **mTLS client cert** and **mTLS client key**: appear only when the files loaded, so a missing row means the load failed and the debug log has the reason.
* **Additional CA cert(s)**: shows the `NODE_EXTRA_CA_CERTS` path without checking that the file loaded, so confirm this one in the debug log.

## Apply network settings to background agents

[Background agents](/docs/en/agent-view) don't run inside the terminal that dispatched them. A per-user supervisor process starts on demand, outlives your shell, and hosts every `claude agents`, `--bg`, and `/background` session. See [How background sessions are hosted](/docs/en/agent-view#how-background-sessions-are-hosted). This changes how the configuration on this page reaches those sessions.

### Set network variables in settings, not the shell

The supervisor is one process shared by every terminal, and it inherits the environment of whichever shell starts it first. If you export a proxy, CA path, or mTLS variable only in your shell, the variable reaches background agents only when that shell started the supervisor. When a different shell started it, background agents silently run without the variable.

Put the same variables in the `env` block of `~/.claude/settings.json` or [managed settings](/docs/en/settings) instead. Every variable on this page can be set there, and settings are the only configuration that reaches every background session on every machine.
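
A minimal sketch of such an `env` block follows. The proxy address and file paths are placeholders, and the optional merge step assumes `jq` is installed and that `~/.claude/settings.json` already exists.

```bash
# Write the env block to a temporary file for review. All values are placeholders.
draft="$(mktemp)"
cat > "$draft" <<'EOF'
{
  "env": {
    "HTTPS_PROXY": "http://proxy.example.com:8080",
    "NO_PROXY": "localhost,127.0.0.1,::1",
    "NODE_EXTRA_CA_CERTS": "/path/to/ca-cert.pem",
    "CLAUDE_CODE_CLIENT_CERT": "/path/to/client-cert.pem",
    "CLAUDE_CODE_CLIENT_KEY": "/path/to/client-key.pem"
  }
}
EOF
echo "Draft written to $draft"

# Optional: print your settings recursively merged with the draft (changes no files)
#   jq -s '.[0] * .[1]' ~/.claude/settings.json "$draft"
```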

### Configure a corporate launcher as a setting

Some organizations require every Claude Code process to start through a corporate launcher that applies sandboxing, network controls, or credential injection. The supervisor and its workers start Claude Code from a fixed path rather than by looking up `claude` on `PATH`, so every background agent bypasses a wrapper you place earlier on `PATH`.

Set the [`processWrapper`](/docs/en/settings-reference#processwrapper) setting to prefix the supervisor, its workers, and the other background processes listed under [What the launcher covers](/docs/en/corporate-launcher#what-the-launcher-covers) with your launcher. The equivalent [`CLAUDE_CODE_PROCESS_WRAPPER`](/docs/en/env-vars) environment variable takes precedence when both are set, and it is subject to the same rule: deliver it through managed settings or `~/.claude/settings.json`, not a shell export. [Run Claude Code behind a corporate launcher](/docs/en/corporate-launcher) covers the contract the launcher must satisfy, what it does and doesn't reach, and how to roll it out.

> [!NOTE]
>
> An already-running supervisor keeps the launch configuration it started with. After deploying the launcher setting, run [`claude daemon stop --any`](/docs/en/agent-view#the-supervisor-process) so the next `claude agents` or `--bg` starts a supervisor that honors it.

## Streaming idle watchdogs

Claude Code runs four independent timers that abort a streaming model response when it goes quiet, so a dead connection fails instead of hanging.

The following table shows which connections each timer covers and how long it waits by default. For the first-byte deadline, the default is the [first attempt's wait](/docs/en/errors#no-response-from-api).

| Timer | Aborts when | Runs on | Default timeout |
| :- | :- | :- | :- |
| First-byte deadline | No response headers arrive after Claude Code sends the request | Direct Anthropic API and [Claude Platform on AWS](/docs/en/claude-platform-on-aws), including through an HTTPS proxy, but not when `ANTHROPIC_BASE_URL` or `ANTHROPIC_AWS_BASE_URL` routes them through a [gateway](/docs/en/gateways). Opt-in for a [Claude apps gateway session](/docs/en/claude-apps-gateway-deploy#retry-an-unanswered-request-sooner-with-the-first-byte-deadline), and on Amazon Bedrock with `CLAUDE_ENABLE_BYTE_WATCHDOG_BEDROCK=1`; doesn't run on Google Cloud's Agent Platform or Microsoft Foundry | 180 seconds on the direct Anthropic API and 300 seconds on Claude Platform on AWS or Amazon Bedrock, plus one second per 32KB of request body |
| Event-level watchdog | No response events parse. Where the byte-level watchdog runs on a connection other than Amazon Bedrock, arriving bytes, including keep-alive pings, also reset this watchdog, for a limited time without a parsed event. That time is about five minutes when bytes arrive at least every 10 seconds. On a Claude apps gateway's 15-second pings it is about 7.5 minutes, so a pings-only stream ends after about 12.5 minutes at the default timeout. | Every provider | 300 seconds |
| Byte-level watchdog | No bytes arrive on the wire, including SSE keep-alive pings | Direct Anthropic API, [Claude Platform on AWS](/docs/en/claude-platform-on-aws), and [gateway](/docs/en/gateways) connections, including a custom `ANTHROPIC_BASE_URL`. Opt-in on Amazon Bedrock `vnd.amazon.eventstream` responses with `CLAUDE_ENABLE_BYTE_WATCHDOG_BEDROCK=1`; doesn't run on Google Cloud's Agent Platform or Microsoft Foundry | 180 seconds on the direct Anthropic API. 300 seconds on Claude Platform on AWS, on Amazon Bedrock, in a [Claude apps gateway](/docs/en/claude-apps-gateway) session, and through a custom `ANTHROPIC_BASE_URL` |
| Body idle timeout | No bytes arrive, counting the wait for response headers | Providers other than the direct Anthropic API, Claude Platform on AWS, and Amazon Bedrock with `CLAUDE_ENABLE_BYTE_WATCHDOG_BEDROCK=1` set, unless [`API_FORCE_IDLE_TIMEOUT`](/docs/en/env-vars) changes that | 5 minutes |
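
The default first-byte deadline grows with the request size. This sketch works through that arithmetic for a body size in KB that is a multiple of 32. The `first_byte_deadline_s` helper is hypothetical.

```bash
# Hypothetical helper: base timeout in seconds plus one second per 32KB of request body.
first_byte_deadline_s() {
  base_seconds="$1"
  body_kb="$2"
  echo $(( base_seconds + body_kb / 32 ))
}

first_byte_deadline_s 180 1024  # direct Anthropic API, 1024KB body: 212
first_byte_deadline_s 300 1024  # Claude Platform on AWS, 1024KB body: 332
```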

Configure the timers with these variables, each detailed in the [environment variables reference](/docs/en/env-vars):

* `CLAUDE_ENABLE_STREAM_WATCHDOG` and `CLAUDE_ENABLE_BYTE_WATCHDOG` force the corresponding watchdog on with `1` or off with `0`, within the connections the table lists; neither variable extends a watchdog to a connection type it doesn't cover. `CLAUDE_ENABLE_BYTE_WATCHDOG` set to `0` also turns off the first-byte deadline.
* `CLAUDE_STREAM_IDLE_TIMEOUT_MS` sets the timeout for both watchdogs. Claude Code raises values below 5 minutes to 5 minutes, and caps the value at 30 minutes for the byte-level watchdog. On v2.1.328 or later, a value above 5 minutes also lengthens the body idle timeout, up to 30 minutes.
* `CLAUDE_BYTE_STREAM_IDLE_TIMEOUT_MS` sets the byte-level watchdog's timeout without changing the event-level watchdog's, clamped to between 10 seconds and 30 minutes, and takes precedence over `CLAUDE_STREAM_IDLE_TIMEOUT_MS` for that watchdog.
* `CLAUDE_STREAM_FIRST_BYTE_TIMEOUT_MS` sets the first-byte deadline. In a Claude apps gateway session, set it to [turn the deadline on](/docs/en/claude-apps-gateway-deploy#retry-an-unanswered-request-sooner-with-the-first-byte-deadline). If you leave the variable unset on another connection where the deadline runs, `CLAUDE_STREAM_IDLE_TIMEOUT_MS` and `CLAUDE_BYTE_STREAM_IDLE_TIMEOUT_MS` change the deadline too. For the limits on the value and the retry's wait, see [No response from API](/docs/en/errors#no-response-from-api).
* `API_TIMEOUT_MS` limits the wait for response headers, not how long a response streams after them. Where the first-byte deadline doesn't run, set `API_TIMEOUT_MS` to a positive value under `300000` to retry an unanswered request in less than 5 minutes. Keep `API_TIMEOUT_MS` above the longest wait for headers, and the longest [non-streaming request](/docs/en/errors#streaming-response-ended-before-any-complete-data-was-received), that you expect: a request that needs longer times out again on each retry.
* `API_FORCE_IDLE_TIMEOUT` set to `0` turns the body idle timeout off, and set to `1` turns it on for every provider. The watchdogs run independently of it, so to let a stream pause longer than their thresholds, also raise or disable them.
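
The precedence and limits for the two watchdog timeouts can be sketched as follows. The helpers are hypothetical and model only the rules listed above.

```bash
# Hypothetical helper: limit $1 to the range [$2, $3].
clamp() {
  if [ "$1" -lt "$2" ]; then echo "$2"; elif [ "$1" -gt "$3" ]; then echo "$3"; else echo "$1"; fi
}

# Event-level watchdog: 300000 ms default, raised to at least 5 minutes.
event_watchdog_ms() {
  value="${CLAUDE_STREAM_IDLE_TIMEOUT_MS:-300000}"
  if [ "$value" -lt 300000 ]; then echo 300000; else echo "$value"; fi
}

# Byte-level watchdog: $1 is the connection's default (180000 or 300000 ms).
byte_watchdog_ms() {
  if [ -n "${CLAUDE_BYTE_STREAM_IDLE_TIMEOUT_MS-}" ]; then
    clamp "$CLAUDE_BYTE_STREAM_IDLE_TIMEOUT_MS" 10000 1800000  # 10 seconds to 30 minutes
  elif [ -n "${CLAUDE_STREAM_IDLE_TIMEOUT_MS-}" ]; then
    clamp "$CLAUDE_STREAM_IDLE_TIMEOUT_MS" 300000 1800000      # 5 to 30 minutes
  else
    echo "$1"
  fi
}

CLAUDE_STREAM_IDLE_TIMEOUT_MS=600000
CLAUDE_BYTE_STREAM_IDLE_TIMEOUT_MS=5000
event_watchdog_ms        # 600000
byte_watchdog_ms 180000  # 10000
```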

## Network access requirements

Claude Code requires access to the following URLs. Allowlist these in your proxy configuration and firewall rules, especially in containerized or restricted network environments. The first-run setup connectivity check points here when it can't reach `api.anthropic.com` or `platform.claude.com`; see [Unable to connect to Anthropic services](/docs/en/errors#unable-to-connect-to-anthropic-services) for the check's messages and recovery steps.

| URL | Required for |
| - | - |
| `api.anthropic.com` | Claude API requests, including the WebFetch [domain safety check](/docs/en/data-usage#webfetch-domain-safety-check), feature flag fetches, and telemetry event logging. If your proxy allows or inspects model requests by URL path, match the `/v1/messages` prefix, because Claude Code can also send them to paths under `/v1/messages/` |
| `claude.ai` | claude.ai account authentication |
| `claude.com` | claude.ai account sign-in opens a `claude.com` page in the browser, which redirects to `claude.ai`; pre-approved WebFetch documentation lookups also reach this host from the CLI |
| `assets-proxy.anthropic.com` | Scripts for the claude.ai page where you authorize Claude Code in your browser. If a proxy blocks this host, claude.ai account sign-in can fail with a "Couldn't finish loading" message |
| `platform.claude.com` | Anthropic Console account authentication. OAuth token exchange, refresh, and revocation also go to this host for claude.ai accounts, so both Console and claude.ai sign-ins require it |
| `sso.claude.com` | Part of the browser sign-in flow for organizations that use single sign-on (SSO). If a proxy blocks this host, those sign-ins can fail |
| `api.workos.com` | SSO sign-in, in the browser you sign in with |
| `auth.workos.com` | SSO sign-in, when the redirect URI or Assertion Consumer Service (ACS) URL in your identity provider's SSO settings for Claude is on this host |
| `setup.workos.com` | The setup pages that open in your browser when you set up or manage SSO or SCIM provisioning from claude.ai's [organization settings](https://claude.ai/admin-settings/organization) |
| `hcaptcha.com`, `*.hcaptcha.com` | The hCaptcha check that runs in the browser you sign in with, for claude.ai and Anthropic Console accounts. If a proxy blocks these hosts, the sign-in can fail with a "couldn't verify your browser" message |
| `captcha.claudeusercontent.com` | The same hCaptcha check, for claude.ai accounts. If a proxy blocks this host, the sign-in can fail |
| `challenges.cloudflare.com` | Cloudflare browser checks that claude.ai can show in your browser before a page loads, including during claude.ai account sign-in. If a proxy blocks this host, the check doesn't finish and shows "Incompatible browser extension or network configuration" |
| `mcp-proxy.anthropic.com` | [MCP connectors from claude.ai](/docs/en/mcp#use-mcp-servers-from-claude-ai), including connectors an organization administrator configures. Connector traffic routes through this proxy; connectors are enabled by default for claude.ai-authenticated users. To stop Claude Code from fetching them, set [`ENABLE_CLAUDEAI_MCP_SERVERS=false`](/docs/en/env-vars) or the [`disableClaudeAiConnectors`](/docs/en/settings-reference#disableclaudeaiconnectors) setting |
| `downloads.claude.ai` | Plugin executable downloads; native installer, native auto-updater, and update version checks |
| `storage.googleapis.com` | Plugin install counts and metadata shown in `/plugin` |
| `storage.googleapis.com` | Native installer and native auto-updater on versions prior to 2.1.116 |
| `registry.npmjs.org` | Plugin installs (fetching npm-source plugin packages and installing plugins' Node.js package dependencies), `npx`-launched MCP servers, and the package registry for npm and bun installs of Claude Code itself |
| `bridge.claudeusercontent.com` | [Claude in Chrome](/docs/en/chrome) extension WebSocket bridge |
| `*.frame.claudeusercontent.com` | [Artifact](/docs/en/artifacts) content reads. The CLI fetches an artifact's files from this host when Claude opens one. You need it only when the Artifact tool is [available](/docs/en/artifacts#availability) for your account. To turn the tool off and drop this requirement, set [`"enableArtifact": false`](/docs/en/settings-reference#enableartifact) or [`CLAUDE_CODE_DISABLE_ARTIFACT=1`](/docs/en/env-vars) |
| `github.com` | Cloning GitHub-hosted [plugin marketplaces](/docs/en/plugins/overview) and plugins, including the official Anthropic marketplace, over HTTPS or SSH. To clone GitHub `owner/repo` sources over HTTPS only, set [`CLAUDE_CODE_PLUGIN_PREFER_HTTPS=1`](/docs/en/env-vars) |
| `api.github.com` | [PR review status](/docs/en/interactive-mode#pr-review-status) and auto mode's [repository visibility](/docs/en/auto-mode-config#define-trusted-infrastructure) check for `github.com` repositories. Optional: if you block this host, Claude Code runs without these checks |
| `raw.githubusercontent.com` | Changelog feed for [`/release-notes`](/docs/en/commands). In interactive sessions, Claude Code also fetches it in the background at startup when its cached changelog doesn't yet cover the running version, such as the first start after an update; non-interactive and cloud sessions never fetch it |
| `*-review.googlesource.com` | Gerrit change lookup on `googlesource.com` checkouts. When a Claude Desktop Code tab session starts or resumes on a [trusted](/docs/en/permissions#project-allow-rules-and-workspace-trust) checkout whose `origin` is a `googlesource.com` host, Claude Code asks that host's `-review` server anonymously for the open change matching HEAD's `Change-Id`, once per start or resume. Other session types skip the lookup, and no other Gerrit host is contacted. Optional: disable with [`CLAUDE_CODE_DISABLE_NONESSENTIAL_TRAFFIC`](/docs/en/env-vars) |
| `http-intake.logs.us5.datadoghq.com` | Operational telemetry events, sent only when the CLI uses the Anthropic API or an [LLM gateway](/docs/en/llm-gateway) at `ANTHROPIC_BASE_URL`. Not sent when you configure the CLI for Amazon Bedrock, Google Cloud's Agent Platform, or Microsoft Foundry. Optional: disable with [`DISABLE_TELEMETRY`](/docs/en/data-usage#telemetry-services) or `DO_NOT_TRACK` |
| `browser-intake-us5-datadoghq.com` | Operational error reports, sent when the CLI uses the Anthropic API directly and a server-side rollout gate enables them. Optional: disable with `DISABLE_ERROR_REPORTING` or `DISABLE_TELEMETRY`; see [Telemetry services](/docs/en/data-usage#telemetry-services) |
| `formulae.brew.sh` | Update version checks on Homebrew installs. Other install methods don't contact this host |
| `code.claude.com` | Claude Code documentation lookups by the built-in claude-code-guide agent and pre-approved WebFetch requests. Blocking this host only affects documentation lookups |

If you install Claude Code through npm or manage your own binary distribution, end users don't need `downloads.claude.ai` for the native installer or auto-updater. Installs through npm or bun do need their package registry, `registry.npmjs.org`, unless your organization mirrors it. The other uses in the table apply regardless of install method.

The two Datadog intake hosts carry only optional operational telemetry, and setting [`CLAUDE_CODE_DISABLE_NONESSENTIAL_TRAFFIC`](/docs/en/env-vars) disables both. Sessions on third-party providers never send to these hosts, even when a platform sets [`CLAUDE_CODE_PROVIDER_MANAGED_BY_HOST`](/docs/en/env-vars) and telemetry metrics default on. Before you finalize your allowlist, see [Telemetry services](/docs/en/data-usage#telemetry-services) for everything Claude Code sends and how to disable it.
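
For a rough test of your allowlist, you can probe hosts from the table with `curl`, which also honors `HTTPS_PROXY` and `NO_PROXY`. The `check_hosts` helper is hypothetical, and this sketch treats any HTTP response as reachable. `curl` uses its own CA configuration and doesn't read `NODE_EXTRA_CA_CERTS`, so its result can differ from Claude Code's.

```bash
# Hypothetical helper: report whether each host returns any HTTP response over HTTPS.
check_hosts() {
  for host in "$@"; do
    if code="$(curl -s -o /dev/null -w '%{http_code}' --max-time 10 "https://$host/")"; then
      echo "$host: reachable (HTTP $code)"
    else
      echo "$host: no response"
    fi
  done
}

# Usage: check_hosts api.anthropic.com platform.claude.com claude.ai downloads.claude.ai
```

A TLS-inspection proxy can answer with its own block page, so look into unexpected status codes rather than reading every response as success.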

### Cloud provider and LLM gateway routing

When using [Amazon Bedrock](/docs/en/amazon-bedrock), [Google Cloud's Agent Platform](/docs/en/google-vertex-ai), [Microsoft Foundry](/docs/en/microsoft-foundry), or a signed-in [Claude apps gateway](/docs/en/claude-apps-gateway) session, model traffic and authentication go to your provider or gateway instead of `api.anthropic.com`, `claude.ai`, or `platform.claude.com`. The WebFetch tool still calls `api.anthropic.com` for its [domain safety check](/docs/en/data-usage#webfetch-domain-safety-check) unless you set `skipWebFetchPreflight: true` in [settings](/docs/en/settings).

If you set your provider or gateway in the Enterprise Admin Console, developers who sign in to your organization also need [these Anthropic hosts](https://claude.com/docs/third-party/claude-desktop/admin-console-claude-code#before-you-start).

If your developers use [fast mode](/docs/en/fast-mode) behind an [LLM gateway](/docs/en/llm-gateway) set with [`ANTHROPIC_BASE_URL`](/docs/en/llm-gateway-connect#set-the-base-url-and-credential), keep `api.anthropic.com` reachable through your proxy. When Claude Code sends the fast mode availability check, it goes to that host through any configured HTTP proxy, never to the gateway. For when the check isn't sent, and the variable that restores fast mode in each case, see [Use fast mode behind proxies and LLM gateways](/docs/en/fast-mode#use-fast-mode-behind-proxies-and-llm-gateways).

### Organization IP allowlists and proxy egress

If your organization has [IP allowlisting](https://support.claude.com/en/articles/13200993-restrict-access-to-claude-with-ip-allowlisting) enabled for Claude, route `bridge.claudeusercontent.com` through the same proxy egress as `claude.ai` and `api.anthropic.com`, for example by placing it in the same Zscaler app segment or Netskope steering policy. If you can't route it that way, add the egress address your proxy uses for that host to your organization's IP allowlist, but only when that address is dedicated to your organization: a shared proxy egress range also admits the proxy vendor's other customers.

Anthropic checks connections to `bridge.claudeusercontent.com` against your organization's IP allowlist using the address they arrive from. If your proxy sends traffic for that host out through an address that isn't on that allowlist, Claude Code can't connect to the [Claude in Chrome](/docs/en/chrome) extension even though the rest of Claude Code works.

### GitHub allow lists and firewalls

[Cloud sessions](/docs/en/claude-code-on-the-web) in Anthropic-hosted environments and [Code Review](/docs/en/code-review) connect to your repositories from Anthropic-managed infrastructure. For a self-hosted environment, see [Network paths](/docs/en/self-hosted-environments#network-paths).

If your GitHub Enterprise Cloud organization restricts access by IP address, enable [IP allow list inheritance for installed GitHub Apps](https://docs.github.com/en/enterprise-cloud@latest/organizations/keeping-your-organization-secure/managing-security-settings-for-your-organization/managing-allowed-ip-addresses-for-your-organization#allowing-access-by-github-apps) and also [add an allow list entry](https://docs.github.com/en/enterprise-cloud@latest/organizations/keeping-your-organization-secure/managing-security-settings-for-your-organization/managing-allowed-ip-addresses-for-your-organization#adding-an-allowed-ip-address) for Anthropic's [outbound IP addresses](https://platform.claude.com/docs/en/api/ip-addresses#outbound-ip-addresses). Inheritance covers only the requests the Claude GitHub App makes as an installation, not the requests it makes on your users' behalf. For other firewalls, see the [Anthropic API IP addresses](https://platform.claude.com/docs/en/api/ip-addresses).
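
If you prefer to script the allow list entries, GitHub's GraphQL API has a `createIpAllowListEntry` mutation. A minimal sketch, assuming the GitHub CLI (`gh`) is signed in with permission to manage the organization and that you copied the outbound addresses into a text file, one per line; the helper name and entry label are hypothetical:

```bash theme={null}
# Hypothetical helper: add_allow_list_entries ORG FILE
add_allow_list_entries() {
  local org="$1" file="$2" owner_id cidr
  # Look up the organization's GraphQL node ID.
  owner_id=$(gh api graphql -f login="$org" --jq '.data.organization.id' \
    -f query='query($login: String!) { organization(login: $login) { id } }') || return 1

  # Create one active entry per non-empty line of FILE.
  while read -r cidr || [ -n "$cidr" ]; do
    [ -n "$cidr" ] || continue
    # "Anthropic outbound" is an assumed label; use your own naming scheme.
    gh api graphql -f ownerId="$owner_id" -f value="$cidr" -f query='
      mutation($ownerId: ID!, $value: String!) {
        createIpAllowListEntry(input: {
          ownerId: $ownerId, allowListValue: $value,
          name: "Anthropic outbound", isActive: true
        }) { ipAllowListEntry { id } }
      }' < /dev/null || return 1
  done < "$file"
}
```

For example, `add_allow_list_entries your-org anthropic-outbound.txt` uses placeholder names for both arguments. The helper doesn't check for existing entries, and it doesn't turn on inheritance for installed apps.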

#### Allow access to GitHub Enterprise Server

For self-hosted [GitHub Enterprise Server](/docs/en/github-enterprise-server) (GHES) instances behind a firewall, allowlist Anthropic's [outbound IP addresses](https://platform.claude.com/docs/en/api/ip-addresses#outbound-ip-addresses) so Anthropic infrastructure can reach your GHES host to clone repositories and post review comments. Keep those addresses allowlisted even if you run sessions in a [self-hosted environment](/docs/en/self-hosted-environments-deploy#configure-git), because Code Review and [hosted pre-session flows](/docs/en/github-enterprise-server#network-requirements) such as the repository picker still connect from Anthropic's side.
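
The firewall rule has the same shape on most platforms: allow each published source range to reach the server. A minimal sketch, assuming a Linux `iptables` firewall that forwards traffic to the server, HTTPS on port 443, and a text file of outbound ranges, one per line; the helper is hypothetical and only prints the rules for review:

```bash theme={null}
# Hypothetical helper: print_ghes_rules SERVER_IP FILE
# Prints one ACCEPT rule per source range without applying anything.
# Port 443 and the FORWARD chain are assumptions about your network.
print_ghes_rules() {
  local server_ip="$1" file="$2" cidr
  while read -r cidr || [ -n "$cidr" ]; do
    [ -n "$cidr" ] || continue
    echo "iptables -A FORWARD -p tcp -s $cidr -d $server_ip --dport 443 -j ACCEPT"
  done < "$file"
}
```

For example, `print_ghes_rules 10.0.0.20 anthropic-outbound.txt` uses a placeholder address and file name. Because `-A` appends, make sure the printed rules land before any existing rule that drops the same traffic.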

### Desktop and claude.ai

The preceding table covers the standalone CLI. The Claude Desktop app and claude.ai in a browser load their application code and user content from Anthropic CDN hosts. These hosts include `assets-proxy.anthropic.com` and the `*.claudeusercontent.com` origins that serve [artifacts](/docs/en/artifacts) in those apps. If you allow `claude.ai` but block these CDN hosts, Claude Desktop and claude.ai can fail to load. See [network access requirements](/docs/en/desktop#network-access-requirements) on the Desktop page.

Claude Desktop and claude.ai also render some tool results inside a conversation as interactive widgets, such as the [MCP Apps](https://claude.com/docs/connectors/building/mcp-apps/getting-started) some connectors provide. These widgets load from generated subdomains of `claudemcpcontent.com`, so allow `*.claudemcpcontent.com` with the wildcard intact. If you block that domain, the widgets don't load, but the rest of the app keeps working.
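
Because the subdomains are generated, you can't list them ahead of time, and only a suffix match covers them. A minimal sketch of that matching, using shell patterns as a stand-in for your proxy's rule syntax; `host_allowed` and the sample host names are hypothetical, and the list holds only the hosts named in this section:

```bash theme={null}
# Hypothetical helper: succeed if the host matches an allowlist pattern.
# This is not a complete allowlist.
host_allowed() {
  case "$1" in
    claude.ai | assets-proxy.anthropic.com) return 0 ;;           # exact hosts
    *.claudeusercontent.com | *.claudemcpcontent.com) return 0 ;; # any subdomain
    *) return 1 ;;
  esac
}

# "abc123" stands in for a generated subdomain; the second host is a lookalike.
for host in abc123.claudemcpcontent.com claudemcpcontent.com.example.net; do
  if host_allowed "$host"; then
    echo "allow $host"
  else
    echo "block $host"
  fi
done
```

Wildcard rules differ between proxy products, so confirm how yours treats nested subdomains.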

#### Third-party hosts for artifact fonts and libraries

An [artifact](/docs/en/artifacts) that loads a typeface from [Google Fonts](/docs/en/artifacts#improve-the-visual-design) also requests `fonts.googleapis.com` and `fonts.gstatic.com`. Both hosts are optional. If you block them, artifacts render in fallback typefaces. Block with a fast rejection rather than a silent drop so the font request fails immediately instead of delaying the page's first render.
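
A deny rule at the proxy is one way to reject quickly, since the proxy answers with an error instead of letting the request hang. A minimal sketch, assuming a Squid proxy; the helper and the ACL name `artifact_fonts` are hypothetical, and the helper only prints configuration lines:

```bash theme={null}
# Hypothetical helper: print_squid_deny ACL_NAME HOST [HOST...]
# Prints a Squid ACL and a deny rule; Squid answers denied requests with 403.
print_squid_deny() {
  local name="$1"
  shift
  printf 'acl %s dstdomain %s\n' "$name" "$*"
  printf 'http_access deny %s\n' "$name"
}

print_squid_deny artifact_fonts fonts.googleapis.com fonts.gstatic.com
```

Squid applies the first `http_access` rule that matches, so place the deny line above any rule that would allow these hosts.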

Artifacts can also load JavaScript libraries, such as React or a charting package, from the following hosts and from no other external host:

* `cdnjs.cloudflare.com`
* `cdn.jsdelivr.net`
* `cdn.tailwindcss.com`
* `code.jquery.com`
* `unpkg.com`
* `cdn.plot.ly`

If you block those hosts, the parts of an artifact that depend on a library don't work. Unlike a blocked font, a blocked library has no fallback. Block these hosts with a fast rejection too, so the library request fails immediately.
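
To see how your network treats each host, you can probe it and look at how the request ends. A minimal sketch, assuming `curl` is installed and uses the same proxy path as the browser; the helper names and the 5-second limit are assumptions:

```bash theme={null}
# Hypothetical helper: classify how a request to one host ends.
probe_host() {
  local rc=0 code
  # The 5-second limit is an assumed threshold for "hanging".
  code=$(curl --silent --output /dev/null --max-time 5 \
    --write-out '%{http_code}' "https://$1/") || rc=$?
  case "$rc" in
    0)  echo "$1: answered with HTTP $code" ;;
    28) echo "$1: timed out, which suggests a silent drop" ;; # curl's timeout exit code
    *)  echo "$1: failed before the timeout (curl exit $rc)" ;;
  esac
}

# Hypothetical helper: probe every library host artifacts can use.
probe_library_hosts() {
  local host
  for host in cdnjs.cloudflare.com cdn.jsdelivr.net cdn.tailwindcss.com \
    code.jquery.com unpkg.com cdn.plot.ly; do
    probe_host "$host"
  done
}
```

Run `probe_library_hosts` from a machine behind the proxy. A proxy that inspects TLS may return its own block page, so check the status code on hosts that answer.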

## Additional resources

* [Settings files and precedence](/docs/en/settings)
* [Environment variables reference](/docs/en/env-vars)
* [Troubleshooting guide](/docs/en/troubleshooting)