# Choose a permission mode
Source: https://code.claude.com/docs/en/permission-modes

Control whether Claude asks before acting. Switch permission modes with Shift+Tab in the CLI, the mode indicator in VS Code, or the mode selector in Desktop.

A permission mode sets which actions Claude can take in a session without asking you first. In Manual mode, Claude Code stops and asks you before most actions that edit files, run shell commands, or reach the network. In [auto mode](#eliminate-prompts-with-auto-mode), a classifier model reviews actions instead of you; [how the classifier evaluates actions](#how-the-classifier-evaluates-actions) lists which actions it reviews and which skip it.

With Claude Code v2.1.283 or later, auto mode is the built-in starting permission mode for interactive terminal and VS Code sessions. On earlier versions, it's the built-in starting permission mode only on Pro, Max, Ultra, and Team plans. [Which mode a session starts in](#which-mode-a-session-starts-in) covers the surfaces and settings that change the starting permission mode. You can also change a running session's permission mode at any time.

## Available modes

Each mode makes a different tradeoff between convenience and oversight. The table below shows what Claude can do without a permission prompt in each mode on your computer. Manual mode appears under its config value, `default`. For a cloud session, see [Switch permission modes](#switch-permission-modes).

| Mode | What runs without asking | Best for |
| :- | :- | :- |
| `default` | File reads inside your working directories and actions such as [starting a subagent](/docs/en/tools-reference#agent-tool-behavior) | Sensitive work, unfamiliar code |
| [`acceptEdits`](#auto-approve-file-edits-with-acceptedits-mode) | Reads, file edits, and common filesystem commands (`mkdir`, `touch`, `mv`, `cp`, etc.) | Iterating on code you're reviewing |
| [`plan`](#analyze-before-you-edit-with-plan-mode) | Reads, plus commands that the [auto mode](#eliminate-prompts-with-auto-mode) classifier reviews and approves | Exploring a codebase before changing it |
| [`auto`](#eliminate-prompts-with-auto-mode) | Everything, with background safety checks | Long tasks, reducing prompt fatigue |
| [`dontAsk`](#allow-only-pre-approved-tools-with-dontask-mode) | File reads inside your working directories and pre-approved tools; anything that would prompt is denied, though a [mod](/docs/en/plugins/mods/overview) you installed can still approve some of those calls | Locked-down CI and scripts |
| [`bypassPermissions`](#skip-all-checks-with-bypasspermissions-mode) | Everything, with a few exceptions | Isolated containers and VMs only |

The CLI accepts `manual` as an alias for `default` wherever you type the value, for example `claude --permission-mode manual` or `"defaultMode": "manual"`.

Each mode has its own rule for writes to [protected paths](#protected-paths). To pre-approve or block specific tools, add [permission rules](/docs/en/permissions#manage-permissions) on top of a permission mode. Deny rules also apply in `bypassPermissions`. For how rules rank against hooks and mods, including the exceptions, see [Precedence among rules, hooks, and mods](/docs/en/permissions#precedence-among-rules-hooks-and-mods).
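
As a minimal sketch of layering rules on a mode, this script prints a settings fragment that starts in `acceptEdits` and adds one rule of each kind.

```python
import json

settings = {
    "permissions": {
        # The mode sets the baseline for what runs without a prompt
        "defaultMode": "acceptEdits",
        # Each list holds rules layered on top of the mode
        "allow": ["Bash(npm test)"],  # pre-approve one exact command
        "ask": ["Bash(git push *)"],  # keep prompting for this
        "deny": ["Read(./.env)"],  # block this read
    }
}

# Print JSON you could paste into a settings file
print(json.dumps(settings, indent=2))
```

Because deny rules also apply in `bypassPermissions`, the `deny` entry holds when you switch modes.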

### Actions no mode auto-approves

Claude Code doesn't auto-approve the following in any mode, including `bypassPermissions`, though in that mode you can [turn off the prompt for dangerous `rm` commands](#turn-off-the-critical-path-removal-prompt-in-bypasspermissions-mode). A [`PermissionRequest` hook](/docs/en/hooks#permissionrequest-decision-control) or a [mod](/docs/en/permissions#precedence-among-rules-hooks-and-mods) can approve some of the actions in this list:

* Tools matched by an explicit [ask rule](/docs/en/permissions#manage-permissions), apart from cases such as a bare `Bash` ask rule where [sandbox auto-allow](/docs/en/permissions#how-permissions-interact-with-sandboxing) replaces the prompt
* Connector tools your organization [set to `ask`](/docs/en/mcp#organization-controls-on-connector-tools), in sessions where that setting reaches Claude Code
* Tools that require user interaction: the built-in `AskUserQuestion` tool and MCP tools marked [`requiresUserInteraction`](/docs/en/mcp#require-approval-for-a-specific-tool)
* The first [file transfer](/docs/en/mcp#approve-files-sent-to-a-connector) from your computer to each supporting connector other than Google Drive, Gmail, and Microsoft 365
* Recognized `rm` and `rmdir` [critical-path removals](#critical-paths) and Bash commands flagged [`Dangerous rm operation not ruled out`](#dangerous-rm-operation-not-ruled-out), apart from [those the auto mode classifier decides](#critical-path-removals-in-each-permission-mode). No allow rule or `PreToolUse` hook `"allow"` approves a critical-path removal. The sandbox's [auto-allow mode](/docs/en/sandbox-setup#auto-allow-mode) [can approve some removals in inline scripts](#critical-paths)
* The [cross-session messaging safeguards](#skip-all-checks-with-bypasspermissions-mode)
* Subscriptions to [MCP events](/docs/en/mcp#mcp-events)
* Reads outside the working directories while the [`permissions.blockReadsOutsideWorkingDirectories`](/docs/en/settings-reference#permissions-blockreadsoutsideworkingdirectories) setting is on: recognized file-reading Bash commands, such as `cat`, prompt even in `bypassPermissions` mode. An [unsandboxed retry](/docs/en/sandbox-setup#the-unsandboxed-retry-escape-hatch) can prompt too. Requires Claude Code v2.1.257 or later.

  A command that the shell parser can't trace, such as one that changes directory more than once or runs a subshell, triggers a permission prompt the same way. That includes commands that name only paths inside your working directories. This permission prompt doesn't apply when the command runs in the [sandbox](/docs/en/sandboxing) and the sandbox enforces the block.

  In auto mode, the [classifier](#how-the-classifier-evaluates-actions) can review file-reading and untraceable commands instead of prompting you. Which ones it reviews depends on your connection and on [server-side review](#server-side-classifier-review):

  * **Direct connection to the Anthropic API, with server-side review**: the classifier reviews both kinds of command, apart from unsandboxed retries. This can also apply in [plan mode while the classifier reviews commands](#analyze-before-you-edit-with-plan-mode).
  * **Cloud provider, [LLM gateway or proxy](/docs/en/llm-gateway), [Claude apps gateway](/docs/en/claude-apps-gateway), or no server-side review**: Claude Code can still ask you to approve either kind of command. The classifier can review a recognized file-reading command instead when both of these are true:
    * The command runs in a sandbox that [enforces the read block](/docs/en/settings-reference#sandboxed-commands-under-the-block)
    * The [`sandbox.autoAllowBashIfSandboxed`](/docs/en/settings-reference#sandbox-autoallowbashifsandboxed) setting is `true` in your user settings, managed settings, or the settings you pass with `--settings`

  On a path that the [`permissions.blockReadsExemptPaths`](/docs/en/settings-reference#permissions-blockreadsexemptpaths) key exempts, some file-reading commands such as `cat` follow your permission rules and mode.
* Writes outside the working directories while [`permissions.blockWritesOutsideWorkingDirectories`](/docs/en/settings-reference#permissions-blockwritesoutsideworkingdirectories) is on: Claude Code refuses `Write`, `Edit`, and `NotebookEdit` calls there, apart from [some of its own files](/docs/en/settings-reference#what-the-write-block-refuses-and-what-stays-writable). The key doesn't limit shell commands, MCP tools, or the programs hooks run, so use [sandboxing](/docs/en/sandboxing) to limit where shell commands write. Requires Claude Code v2.1.314 or later.

Claude Code doesn't auto-approve PowerShell commands flagged `could not fully check your permission rules` either. Approve the prompt if you trust the command. If Claude Code denies the command, ask Claude to reword it.
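
The auto mode conditions for `permissions.blockReadsOutsideWorkingDirectories` are easier to follow as a single predicate. This is a simplified model of the two connection cases above, not Claude Code's implementation; the function, its parameters, and the `kind` values are hypothetical names, and exempt paths are left out.

```python
def classifier_can_review(
    kind: str,  # hypothetical values: "file_read" or "untraceable"
    *,
    direct_api: bool,
    server_side_review: bool,
    unsandboxed_retry: bool = False,
    sandbox_enforces_block: bool = False,
    auto_allow_if_sandboxed: bool = False,
) -> bool:
    """Model whether the auto mode classifier can review a command under the read block."""
    if direct_api and server_side_review:
        # Both kinds of command go to the classifier, apart from unsandboxed retries
        return not unsandboxed_retry
    # Any other connection: only recognized file-reading commands qualify,
    # and only when both sandbox conditions hold
    return kind == "file_read" and sandbox_enforces_block and auto_allow_if_sandboxed


print(classifier_can_review("untraceable", direct_api=True, server_side_review=True))  # True
print(classifier_can_review("file_read", direct_api=False, server_side_review=True))  # False
```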

## Common setups

Permission modes decide whether Claude asks before an action. The [Bash sandbox](/docs/en/sandboxing) and outer [isolation boundaries](/docs/en/sandbox-environments) decide what an action can reach once it runs. As a starting point, each row below pairs a goal with the flags or settings that get you there and the isolation it needs. [Available modes](#available-modes) lists what runs without a prompt in each mode.

| You want to | Start with | Isolation needed | Notes |
| :- | :- | :- | :- |
| Answer permission prompts yourself | Manual mode: `claude --permission-mode default` | None | Sensitive work, unfamiliar code |
| Iterate locally with fewer prompts, without a classifier | Manual mode plus the Bash sandbox in [auto-allow mode](/docs/en/sandbox-setup#sandbox-modes): `claude --permission-mode default`, then run `/sandbox` and select auto-allow | The built-in Bash sandbox, on macOS, Linux, and WSL2 | Some commands still prompt, as [Auto-allow mode](/docs/en/sandbox-setup#auto-allow-mode) describes. To turn the sandbox on from a settings file instead, set [`sandbox.enabled`](/docs/en/settings-reference#sandbox-enabled) and [`sandbox.autoAllowBashIfSandboxed`](/docs/en/settings-reference#sandbox-autoallowbashifsandboxed) to `true` |
| Explore before changing anything | `claude --permission-mode plan` | None | See [Review and approve a plan](#review-and-approve-a-plan) |
| Work hands-off in auto mode | `claude --permission-mode auto`, the [built-in starting permission mode](#which-mode-a-session-starts-in) with v2.1.283 or later | None; a sandbox or container adds defense in depth | Requires a [supported model](#eliminate-prompts-with-auto-mode), and your organization can [turn auto mode off](#eliminate-prompts-with-auto-mode) |
| Run unattended in CI and deny tool calls that need approval | `claude -p "run the test suite" --permission-mode dontAsk --allowedTools "Bash(npm test)" "Read"` | None beyond what your CI runner provides | [Cloud sessions](/docs/en/claude-code-on-the-web) ignore `dontAsk` from settings files |
| Run fully unattended inside a container | `claude -p "<prompt>" --dangerously-skip-permissions` | Required: a container, VM, or the [sandbox runtime](/docs/en/sandbox-environments#sandbox-runtime); on Linux and macOS, run it as a [non-root user](#skip-all-checks-with-bypasspermissions-mode) | Cloud sessions ignore this mode from settings files. In this `-p` run, the [few calls that would still prompt](#skip-all-checks-with-bypasspermissions-mode) are denied instead |

To combine the Bash sandbox with a permission mode, see [when sandboxed commands prompt](/docs/en/sandbox-setup#sandbox-modes) and [how isolation relates to permission modes](/docs/en/sandbox-environments#how-isolation-relates-to-permission-modes).
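
The Manual mode plus sandbox setup can also live in a settings file. This sketch assumes that dotted names such as `sandbox.enabled` map to nested JSON objects, the same way `permissions.defaultMode` does; `nest` is a hypothetical helper that does the conversion.

```python
import json


def nest(dotted: dict) -> dict:
    """Hypothetical helper: turn {"a.b": 1} into {"a": {"b": 1}}."""
    result: dict = {}
    for key, value in dotted.items():
        *parents, leaf = key.split(".")
        node = result
        for parent in parents:
            # Reuse the parent object when two keys share a prefix
            node = node.setdefault(parent, {})
        node[leaf] = value
    return result


settings = nest({
    "permissions.defaultMode": "default",  # Manual mode
    "sandbox.enabled": True,
    "sandbox.autoAllowBashIfSandboxed": True,
})
print(json.dumps(settings))
# {"permissions": {"defaultMode": "default"}, "sandbox": {"enabled": true, "autoAllowBashIfSandboxed": true}}
```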

## Which mode a session starts in

When you start a new session in a terminal, Claude Code takes the permission mode from the first of these that applies:

1. The `--permission-mode` flag, or `--dangerously-skip-permissions`

2. `permissions.defaultMode` in a [settings file](/docs/en/settings#where-settings-live)

   If you set `"auto"` or `"bypassPermissions"` in `.claude/settings.json` or `.claude/settings.local.json`, the value [doesn't take effect](/docs/en/settings-reference#permissions-defaultmode). If you set `"bypassPermissions"` in one of those files and no other settings file sets `defaultMode`, the session starts in Manual mode.

3. The built-in default
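
The order above can be sketched as a first-match lookup. This is a simplified model with hypothetical function and scope names. It covers the case where at most one settings file sets `defaultMode`.

```python
from typing import Optional

# Hypothetical scope names for .claude/settings.json and .claude/settings.local.json
PROJECT_SCOPES = {"project", "local"}
IGNORED_IN_PROJECT = {"auto", "bypassPermissions"}


def starting_mode(flag: Optional[str], setting: Optional[tuple], builtin: str) -> str:
    """setting is the (scope, defaultMode) pair from the one file that sets it, or None."""
    if flag is not None:
        return flag  # 1. A command-line flag wins
    if setting is not None:
        scope, value = setting
        if scope not in PROJECT_SCOPES or value not in IGNORED_IN_PROJECT:
            return value  # 2. A value that takes effect
        # An ignored project "bypassPermissions" with nothing else set means Manual
        if value == "bypassPermissions":
            return "default"
    return builtin  # 3. The built-in default


print(starting_mode("plan", ("user", "acceptEdits"), "auto"))  # plan
print(starting_mode(None, ("project", "bypassPermissions"), "auto"))  # default
```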

Conversations the VS Code extension starts follow the extension's own list in [Switch permission modes](#switch-permission-modes). For the permission mode Claude Code starts a resumed session in, see [permission mode on resume](/docs/en/sessions#permission-mode-on-resume).

The built-in `auto` default requires Claude Code v2.1.228 or later on macOS, Linux, and WSL, and v2.1.233 or later on native Windows. On earlier versions, the built-in default is Manual.

The built-in default depends on how you run Claude Code. The first row that matches your session applies. The table covers sessions you start in a terminal or through the VS Code extension; for the desktop app and claude.ai, see the Desktop and Web tabs in [Switch permission modes](#switch-permission-modes).

| How you run Claude Code | Built-in starting permission mode |
| :- | :- |
| Any settings file sets `disableAutoMode` to `"disable"` | `default` |
| `claude -p` or the [Agent SDK](/docs/en/agent-sdk/permissions#permission-modes) | `default` |
| Your organization has the [HIPAA configuration](#hipaa-configuration) applied and the session is [eligible for it](/docs/en/hipaa-setup#check-how-developers-sign-in-and-connect) | `default` on v2.1.285 through v2.1.325. Other versions follow the next row |
| In a terminal or through the [VS Code extension](/docs/en/vs-code) | `auto` with Claude Code v2.1.283 or later; on earlier versions, `auto` on Pro, Max, Ultra, or Team plans in sessions that [fetch feature flags](/docs/en/env-vars#features-that-need-feature-flag-fetching), and `default` otherwise |

When the flag, a settings file, or the built-in default selects `auto` but auto mode isn't available to the session, Claude Code starts the session in Manual instead. Auto mode is unavailable when Anthropic has temporarily turned it off server-side, or when the session doesn't meet the [availability requirements](#eliminate-prompts-with-auto-mode), for example because a settings file turns auto mode off or the model doesn't support it.
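
To see how the version thresholds interact, here is a minimal sketch of the table, the platform minimums, and the fallback to Manual. The function and parameter names are hypothetical, versions are modeled as tuples, and the `claude -p` row follows the table as written, without the behavior of versions before v2.1.302.

```python
from typing import Optional

PLANS_WITH_EARLY_AUTO = {"Pro", "Max", "Ultra", "Team"}


def builtin_default(
    version: tuple,
    *,
    auto_disabled: bool = False,  # a settings file sets disableAutoMode
    headless: bool = False,  # claude -p or the Agent SDK
    hipaa_eligible: bool = False,
    plan: Optional[str] = None,
    fetches_flags: bool = True,
    native_windows: bool = False,
) -> str:
    """Hypothetical model of the table: the first matching row applies."""
    if auto_disabled or headless:
        return "default"
    if hipaa_eligible and (2, 1, 285) <= version <= (2, 1, 325):
        return "default"
    if version >= (2, 1, 283):
        return "auto"
    # Older versions need the platform minimum, an eligible plan, and feature flags
    minimum = (2, 1, 233) if native_windows else (2, 1, 228)
    if version >= minimum and plan in PLANS_WITH_EARLY_AUTO and fetches_flags:
        return "auto"
    return "default"


def with_fallback(selected: str, auto_available: bool) -> str:
    """Start in Manual when auto is selected but unavailable."""
    return "default" if selected == "auto" and not auto_available else selected


print(builtin_default((2, 1, 290), hipaa_eligible=True))  # default
print(builtin_default((2, 1, 230), plan="Pro"))  # auto
print(with_fallback("auto", auto_available=False))  # default
```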

The first time the built-in default starts one of your sessions in auto mode, Claude Code shows a notice that links to this page:

* In a terminal, once, at the top of the session
* In the VS Code extension, on the new-conversation screen, until you dismiss the notice

If your `~/.claude/settings.json` sets a `defaultMode` other than `auto` and no other settings file sets one, your sessions keep starting in that mode.

On Pro, Max, Ultra, and Team plans, and in sessions that [don't fetch feature flags](/docs/en/env-vars#features-that-need-feature-flag-fetching), Claude Code asks once whether to change that `defaultMode` setting to auto mode. The question appears in the terminal or in the VS Code extension. If you decline, your setting stays as it is.

### Tool calls denied in `claude -p` and Agent SDK runs

In Claude Code v2.1.302 or later, `claude -p` and [Agent SDK](/docs/en/agent-sdk/permissions#permission-modes) runs with [no permission mode set](#which-mode-a-session-starts-in) start in Manual mode. This mode appears as `default` in SDK options and settings. Claude Code denies calls that need approval unless an allow rule, a hook, a `canUseTool` callback, or `--permission-prompt-tool` approves them.

To get these calls approved, add allow rules or start in auto mode:

* **[Add allow rules](/docs/en/permissions#manage-permissions)**: list the calls to approve in advance. For example, pass [`--allowedTools "Bash(npm test)"`](/docs/en/headless#auto-approve-tools) to `claude -p`, or set your SDK's [allowed-tools option](/docs/en/agent-sdk/permissions#allow-and-deny-rules).
* **Start in [auto mode](#eliminate-prompts-with-auto-mode)**: a classifier model reviews calls, so you list nothing beforehand. Pass `--permission-mode auto` to `claude -p`, or set your SDK's [permission mode option](/docs/en/agent-sdk/permissions#set-permission-mode).

These examples show the auto mode form for the CLI and each SDK:

> [tab] CLI
>
> ```bash
> claude -p "Run the test suite and fix any failures" --permission-mode auto
> ```

> [tab] TypeScript
>
> ```typescript
> const options = {
>   // `as const` keeps the literal type "auto" instead of widening it to string
>   permissionMode: "auto" as const
> };
> ```

> [tab] Python
>
> ```python
> from claude_agent_sdk import ClaudeAgentOptions
>
> options = ClaudeAgentOptions(permission_mode="auto")
> ```

Before v2.1.302, these runs could start in auto mode if they didn't [fetch feature flags](/docs/en/env-vars#features-that-need-feature-flag-fetching), for example on a [third-party provider](/docs/en/third-party-integrations) or with `DISABLE_TELEMETRY`.
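
If a script launches `claude -p`, it can pick one of the two options explicitly instead of relying on the version's default. This sketch only builds the command line, using the flags on this page; `headless_argv` is a hypothetical helper.

```python
import shlex
from typing import Optional


def headless_argv(prompt: str, allowed_tools: Optional[list] = None) -> list:
    """Hypothetical helper: use allow rules when given, otherwise start in auto mode."""
    argv = ["claude", "-p", prompt]
    if allowed_tools:
        # Each rule stays a single argument, even when it contains spaces
        return argv + ["--allowedTools", *allowed_tools]
    return argv + ["--permission-mode", "auto"]


print(shlex.join(headless_argv("Run the test suite", ["Bash(npm test)"])))
# claude -p 'Run the test suite' --allowedTools 'Bash(npm test)'
print(shlex.join(headless_argv("Run the test suite")))
# claude -p 'Run the test suite' --permission-mode auto
```

Passing the list to `subprocess.run` without a shell avoids quoting problems with the parentheses in a rule such as `Bash(npm test)`.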

### Start in a different permission mode

You can set the starting permission mode for one session or as a default:

| To set the starting permission mode for | Do this |
| :- | :- |
| One session you're about to start | Pass the permission mode as a flag, for example `claude --permission-mode default` |
| Every terminal session you start on this machine | Set `permissions.defaultMode` in `~/.claude/settings.json` |
| Every terminal session you start in one project | Set `permissions.defaultMode` in the project's `.claude/settings.json`. Sessions you start in a terminal honor every value except `auto` and `bypassPermissions` |
| Every terminal session in your organization | Set `permissions.defaultMode` in [managed settings](/docs/en/managed-settings). A session may start in another permission mode until a [server-managed value](/docs/en/server-managed-settings#fetch-and-caching-behavior) is cached |

For terminal sessions, a project or managed default [takes precedence](/docs/en/settings#settings-precedence) over the one in `~/.claude/settings.json`.

With a managed default, developers can still switch terminal sessions to auto mode. To remove auto mode from those sessions, set `permissions.disableAutoMode` to `"disable"` in managed settings.

This example makes every terminal session on your machine start in Manual mode, whose config value is `default`. Save it in `~/.claude/settings.json`:

```json
{
  "permissions": {
    "defaultMode": "default"
  }
}
```

The next session you start shows `⏸ manual mode on` in the status bar.
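
If the file already holds other settings, merge the key in rather than replacing the file. This is a minimal sketch, assuming the file is plain JSON; `set_default_mode` is a hypothetical helper, and the demo writes to a temporary directory instead of `~/.claude/settings.json`.

```python
import json
import tempfile
from pathlib import Path

# Config values from this page, plus the `manual` alias
MODES = {"default", "manual", "acceptEdits", "plan", "auto", "dontAsk", "bypassPermissions"}


def set_default_mode(path: Path, mode: str) -> dict:
    """Hypothetical helper: set permissions.defaultMode and keep every other key."""
    if mode not in MODES:
        raise ValueError(f"unknown permission mode: {mode}")
    settings = json.loads(path.read_text()) if path.exists() else {}
    settings.setdefault("permissions", {})["defaultMode"] = mode
    path.parent.mkdir(parents=True, exist_ok=True)
    path.write_text(json.dumps(settings, indent=2) + "\n")
    return settings


with tempfile.TemporaryDirectory() as tmp:
    demo = Path(tmp) / "settings.json"
    demo.write_text('{"sandbox": {"enabled": true}}')
    result = set_default_mode(demo, "default")

print(result)  # {'sandbox': {'enabled': True}, 'permissions': {'defaultMode': 'default'}}
```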

The VS Code extension doesn't read project settings for the starting permission mode. To set one in the extension, or to change the permission mode of a running session, see [Switch permission modes](#switch-permission-modes).

### Permission modes with the HIPAA configuration

If your organization has the [HIPAA configuration](/docs/en/hipaa-setup) applied, terminal and VS Code sessions on Claude Code v2.1.326 or later start in auto mode [by default](#which-mode-a-session-starts-in). On v2.1.285 through v2.1.325, an [eligible session](/docs/en/hipaa-setup#check-how-developers-sign-in-and-connect) starts in Manual mode by default.

To keep starting in Manual mode, see [Start in a different permission mode](#start-in-a-different-mode). To turn off auto mode or `bypassPermissions` for your organization:

* **Remove auto mode**: set [`permissions.disableAutoMode`](/docs/en/settings-reference#disableautomode) to `"disable"` in managed settings
* **Block `bypassPermissions`**: set [`permissions.disableBypassPermissionsMode`](/docs/en/settings-reference#permissions-disablebypasspermissionsmode) to `"disable"` in managed settings
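
As a sketch, this script prints a managed settings fragment that applies both options. It assumes both keys nest under `permissions`, as their dotted names suggest, and it leaves out where your organization deploys the file.

```python
import json

managed_settings = {
    # Assumption: both keys nest under "permissions"
    "permissions": {
        "disableAutoMode": "disable",  # remove auto mode
        "disableBypassPermissionsMode": "disable",  # block bypassPermissions
    }
}

print(json.dumps(managed_settings, indent=2))
```

Both keys take the string `"disable"`, not the boolean `true`.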

## Switch permission modes

Each interface has its own control for switching permission modes during a session and its own way of choosing the permission mode new sessions start in. The tabs below cover each interface's controls.

> [tab] CLI
>
> **During a session**: press `Shift+Tab` to cycle permission modes. From `auto`, the first press switches to `default`, and the cycle then runs `default` → `acceptEdits`, then `plan` where available. The status bar shows the active mode as a gray `⏸ manual mode on` for `default`, or as `⏵⏵ accept edits on`, `⏸ plan mode on`, `⏵⏵ auto mode on`, `⏵⏵ don't ask on`, or `⏵⏵ bypass permissions on`.
>
> For example, in a session that started in auto mode, the status bar under the prompt changes with each press of `Shift+Tab`: auto mode on, manual mode on, accept edits on, plan mode on, then auto mode on again.
>
> Not every mode is in the default cycle:
>
> * `auto`: appears when [auto mode is available](#eliminate-prompts-with-auto-mode); cycling to it switches permission modes without a confirmation prompt
> * `bypassPermissions`: appears after you start with `--permission-mode bypassPermissions`, `--dangerously-skip-permissions`, `--allow-dangerously-skip-permissions`, or `permissions.defaultMode: "bypassPermissions"` in [user, `--settings`, or managed settings](/docs/en/settings-reference#permissions-defaultmode). The `--allow-` variant adds the permission mode to the cycle without activating it
> * `dontAsk`: never appears in the cycle; set it with `--permission-mode dontAsk`
> * `plan`: skipped in sessions where [`/plan` opens a sidebar](#plan-in-a-sidebar)
>
> When enabled, `bypassPermissions` and `auto` come last in the cycle, in that order. With both enabled, you pass through `bypassPermissions` on the way to `auto`.
>
> **From a Bash permission prompt**: in the Manual and `acceptEdits` permission modes, when [auto mode](#eliminate-prompts-with-auto-mode) is available, Claude Code adds **Yes, and switch to auto mode** to a Bash command's permission prompt. Select it to approve the command and switch the session to auto mode. [PowerShell tool](/docs/en/tools-reference#powershell-tool) prompts don't offer the option. Requires Claude Code v2.1.247 or later.
>
> Claude Code doesn't add the option to prompts forced by one of your [`ask` rules](/docs/en/permissions#manage-permissions) or by a [hook](/docs/en/hooks#pretooluse-decision-control), because auto mode still shows you those prompts, so switching wouldn't remove them.
>
> **At startup**: pass the permission mode as a flag.
>
> ```bash
> claude --permission-mode plan
> ```
>
> **As a default**: set `permissions.defaultMode` at the scope you want, as described in [Start in a different permission mode](#start-in-a-different-mode).
>
> The same `--permission-mode` flag works with `-p` for [non-interactive runs](/docs/en/headless).
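
The CLI's `Shift+Tab` order can be modeled as a list that wraps around. This is a simplified sketch with hypothetical function names; it covers only modes that are in the cycle, so it doesn't model pressing the key from `dontAsk`.

```python
def build_cycle(plan: bool = True, bypass: bool = False, auto: bool = True) -> list:
    """Hypothetical model: each flag says whether that mode is in the cycle."""
    cycle = ["default", "acceptEdits"]
    if plan:
        cycle.append("plan")
    # bypassPermissions and auto come last, in that order
    if bypass:
        cycle.append("bypassPermissions")
    if auto:
        cycle.append("auto")
    return cycle


def press(cycle: list, current: str, times: int) -> list:
    """Return the mode shown after each press, wrapping at the end of the cycle."""
    start = cycle.index(current)
    return [cycle[(start + n) % len(cycle)] for n in range(1, times + 1)]


print(press(build_cycle(), "auto", 4))
# ['default', 'acceptEdits', 'plan', 'auto']
print(press(build_cycle(bypass=True), "plan", 2))
# ['bypassPermissions', 'auto']
```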

> [tab] VS Code
>
> **During a session**: click the mode indicator at the bottom of the prompt box. It uses these labels for the modes on this page:
>
> | UI label | Mode |
> | :- | :- |
> | Manual | `default` |
> | Accept edits | `acceptEdits` |
> | Plan | `plan` |
> | Auto | `auto` |
> | Bypass permissions | `bypassPermissions` |
>
> **As a default**: to pin the permission mode conversations start in, set `claudeCode.initialPermissionMode` in your VS Code [user or remote settings](/docs/en/vs-code-settings#permission-and-context-settings) to `default`, `manual`, `acceptEdits`, `plan`, or `bypassPermissions`. The setting doesn't accept `auto`; to start in Auto, leave it unset and pick **Auto** from the mode indicator once, as item 2 below describes. The extension starts each new conversation in the first of these that applies:
>
> 1. `claudeCode.initialPermissionMode`
> 2. The mode you last picked from the mode indicator, if it was Manual, Accept edits, or Auto. Picking Plan or Bypass permissions applies to that conversation only
> 3. `permissions.defaultMode` from [managed settings](/docs/en/managed-settings) or `~/.claude/settings.json`
> 4. The [built-in default](#which-mode-a-session-starts-in) for your plan, provider, and organization settings
>
> The extension never reads a project's `.claude/settings.json` or `.claude/settings.local.json` for the starting permission mode. When `claudeCode.claudeProcessWrapper` is set, items 3 and 4 don't apply: those conversations start in Manual unless item 1 or item 2 sets a permission mode.
>
> Before v2.1.283, item 3 applied only on Pro, Max, Ultra, and Team plans in sessions that [fetch feature flags](/docs/en/env-vars#features-that-need-feature-flag-fetching).
>
> Auto appears in the mode indicator when [auto mode is available](#eliminate-prompts-with-auto-mode).
>
> Bypass permissions requires the **Allow dangerously skip permissions** toggle in the extension settings. Without it, the permission mode doesn't appear in the indicator, and a `bypassPermissions` value from item 1 or item 3 starts the conversation in Manual instead. Auto from any item likewise starts the conversation in Manual when auto mode isn't available.
>
> See the [VS Code guide](/docs/en/vs-code-guide#switch-permission-modes) for extension-specific details.
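
The extension's four-item order and its fallbacks to Manual can be sketched as follows. This is a simplified model for v2.1.283 or later, not the extension's code; the function and parameter names are hypothetical.

```python
from typing import Optional

# Only these picks carry over to new conversations
REMEMBERED_PICKS = {"default", "acceptEdits", "auto"}


def vscode_start_mode(
    initial: Optional[str] = None,  # 1. claudeCode.initialPermissionMode
    last_pick: Optional[str] = None,  # 2. last pick from the mode indicator
    settings_default: Optional[str] = None,  # 3. managed or user defaultMode
    builtin: str = "auto",  # 4. built-in default
    process_wrapper: bool = False,  # claudeCode.claudeProcessWrapper is set
    bypass_toggle: bool = False,
    auto_available: bool = True,
) -> str:
    """Hypothetical model of the starting mode for a new conversation."""
    if initial is not None:
        mode = initial
    elif last_pick in REMEMBERED_PICKS:
        mode = last_pick
    elif process_wrapper:
        mode = "default"  # items 3 and 4 don't apply
    else:
        mode = settings_default or builtin
    # Fall back to Manual when the selected mode can't be used
    if mode == "bypassPermissions" and not bypass_toggle:
        return "default"
    if mode == "auto" and not auto_available:
        return "default"
    return "default" if mode == "manual" else mode


print(vscode_start_mode(last_pick="plan", settings_default="acceptEdits"))  # acceptEdits
print(vscode_start_mode(initial="bypassPermissions"))  # default
```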

> [tab] JetBrains
>
> The JetBrains plugin runs Claude Code in the IDE terminal, so switching permission modes works the same as in the CLI: press `Shift+Tab` to cycle, or pass `--permission-mode` when launching.

> [tab] Desktop
>
> **During a session**: in the Code tab, use the mode selector in the row under the prompt box. If you see **Permission mode** in the prompt box's **+** menu, switch modes there. Some permission modes have requirements:
>
> * **Auto**: if it's grayed out or missing, check the model, your Desktop version, and your organization's settings against [Auto mode availability](/docs/en/desktop#auto-mode-availability).
> * **Bypass permissions**: requires the **Allow bypass permissions mode** toggle in Desktop settings on Pro, Max, and Ultra plans; on Team and Enterprise plans, organization policy controls it instead.
>
> Cowork has its own permission modes. See the [Cowork docs](https://claude.com/docs/cowork/overview).
>
> For desktop-specific details, see [Choose a permission mode](/docs/en/desktop#choose-a-permission-mode) in the Desktop guide.
>
> **As a default**: set [`permissions.defaultMode`](/docs/en/settings-reference#permissions-defaultmode) in [settings](/docs/en/settings#where-settings-live). The desktop app reads the same settings files as the CLI and applies the permission mode to new local sessions.
>
> A mode you pick in the mode selector in a local session is remembered per folder and outranks a `defaultMode` in the project's `.claude/` settings. A new local session can still start in a `defaultMode` from `~/.claude/settings.json` or managed settings, so check the permission mode before your first message. If you pick Plan, it applies to this session only.
>
> For where `defaultMode` goes in a settings file, see the example under [Start in a different permission mode](#start-in-a-different-mode).

> [tab] Web and mobile
>
> On [claude.ai/code](https://claude.ai/code), click the **+** button in the prompt box, then select the **Permission mode** option. If you don't see that option, use the mode dropdown in the prompt box.
>
> In the mobile app, tap the **+** button in the prompt box, then the **Permission** row. If you don't see that row, tap the **More** row first.
>
> Cloud sessions and Remote Control sessions offer different permission modes:
>
> * **[Cloud sessions](/docs/en/claude-code-on-the-web)**: Accept edits, Plan, and Auto. In most cloud sessions, Accept edits mode lets Claude run most shell commands and make most file edits without asking. Cloud sessions honor `defaultMode: "acceptEdits"` from settings. Auto mode appears unless your organization turns it off, and on claude.ai/code it's grayed out if the selected model doesn't [support it](#eliminate-prompts-with-auto-mode). Bypass permissions isn't available.
> * **[Remote Control](/docs/en/remote-control) sessions** on your local machine: Manual, Accept edits, Plan, and Auto for a session you started yourself. You can't select Bypass permissions from the app. To use Auto, the session has to meet the auto mode [availability requirements](#eliminate-prompts-with-auto-mode). For a project thread running on your computer, see [Run a thread on your own computer](/docs/en/claude-projects#run-a-thread-on-your-own-computer).
>   * Except for Bypass permissions, the dropdown shows the permission mode the local session is in, including one set from the terminal. It updates when the permission mode changes in the app or in the terminal.
>   * Sessions hosted by the [desktop app](/docs/en/desktop) or the [VS Code extension](/docs/en/vs-code) report permission mode changes to claude.ai as they happen, the same as sessions hosted in a terminal.
>
> For Remote Control, the local machine running the session must be signed in with your claude.ai account; API keys aren't supported. You can also set the starting permission mode when launching that local session:
>
> ```bash
> claude remote-control --permission-mode acceptEdits
> ```

## Auto-approve file edits with acceptEdits mode

`acceptEdits` mode lets Claude create and edit files in your working directory without prompting. The status bar shows `⏵⏵ accept edits on` while this mode is active. This section covers sessions on your computer. For a cloud session, see [Switch permission modes](#switch-permission-modes).

In addition to file edits, `acceptEdits` mode auto-approves common filesystem Bash commands: `mkdir`, `touch`, `rm`, `rmdir`, `mv`, `cp`, and `sed`. Except for `touch`, these commands are also auto-approved when prefixed with safe environment variables such as `LANG=C` or `NO_COLOR=1`, or with process wrappers such as `timeout`, `nice`, or `nohup`. As with file edits, auto-approval applies only to paths inside your working directory or `additionalDirectories`.

You can still see a permission prompt in `acceptEdits` mode. Examples include:

* Paths outside that scope
* Writes to [protected paths](#protected-paths)
* Recognized `rm` and `rmdir` [critical-path removals](#critical-paths)
* `touch` with anything beyond plain file paths, for example an option, a glob, or a prefix such as `timeout 5` or `LANG=C`
* All other Bash commands except the [built-in read-only set](/docs/en/permissions#read-only-commands)

Each path also goes through the [symlink check](/docs/en/permissions#symlinks), so a write that resolves outside that scope isn't auto-approved either.
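
As a minimal sketch, the `touch` rule and the symlink check might combine like this. The function names are hypothetical, and the model checks only options, globs, and prefixes and ignores protected paths; it's meant to show why a path that looks in scope can still prompt.

```python
import os
import shlex
import tempfile
from pathlib import Path

# Glob characters: an argument with one of these isn't a plain file path
SPECIAL = set("*?[")


def in_scope(path: str, roots: list) -> bool:
    """Resolve symlinks first, then compare against each allowed directory."""
    resolved = Path(os.path.realpath(path))
    return any(resolved.is_relative_to(os.path.realpath(root)) for root in roots)


def touch_auto_approved(command: str, cwd: str, roots: list) -> bool:
    """Hypothetical model: bare `touch` with plain, in-scope file paths only."""
    words = shlex.split(command)
    if len(words) < 2 or words[0] != "touch":
        return False  # also rejects prefixes such as LANG=C or timeout 5
    paths = words[1:]
    if any(p.startswith("-") or SPECIAL & set(p) for p in paths):
        return False  # options and globs
    return all(in_scope(os.path.join(cwd, p), roots) for p in paths)


with tempfile.TemporaryDirectory() as work, tempfile.TemporaryDirectory() as other:
    os.symlink(other, os.path.join(work, "link"))  # points outside the scope
    commands = ["touch notes.txt", "touch *.txt", "LANG=C touch notes.txt", "touch link/notes.txt"]
    results = [touch_auto_approved(c, work, [work]) for c in commands]

print(results)  # [True, False, False, False]
```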

When the [PowerShell tool](/docs/en/tools-reference#powershell-tool) is enabled, `acceptEdits` mode also auto-approves `Set-Content`, `Add-Content`, `Clear-Content`, and `Remove-Item` on in-scope paths, along with their common aliases. The same scope and protected-path rules apply, and `Remove-Item` gets [its own check](#remove-item-in-powershell). A positional argument that contains a quote character, such as the apostrophe in `Set-Content .\notes.txt "It's done"`, still prompts even on in-scope paths, because Claude Code can't statically validate an argument whose quoted and unquoted readings differ. Pass the content through a named parameter such as `-Value` to avoid the prompt.

Use `acceptEdits` when you want to review changes in your editor or via `git diff` after the fact rather than approving each edit inline.

Press `Shift+Tab` once from Manual mode to enter `acceptEdits` mode, or start a session in it directly:

```bash
claude --permission-mode acceptEdits
```

## Analyze before you edit with plan mode

Plan mode tells Claude to research and propose changes before starting the work. Claude reads files, runs shell commands to explore, and writes a plan. Edits through Claude's file tools are usually blocked until you approve the edit or the plan, but a shell command that runs during planning can change your files.

What happens to a shell command during planning depends on the session, and the first of these cases that matches applies:

* **Interactive terminal sessions with bypass permissions available**: planning commands can run with neither the classifier nor a prompt. [Skip all checks with bypassPermissions mode](#skip-all-checks-with-bypasspermissions-mode) covers what still prompts there.
* **[Auto mode](/docs/en/auto-mode-config) available and the `useAutoModeDuringPlan` setting on**, which it is by default: the classifier reviews shell commands other than some [critical-path removals](#critical-paths) instead of asking you to approve them. From February 16, 2027, [permission prompts can replace this review](#permission-prompts-in-plan-mode).
* **Auto mode not available, or `useAutoModeDuringPlan` off**: commands outside the [built-in read-only set](/docs/en/permissions#read-only-commands) prompt for approval, including when the sandbox's [auto-allow mode](/docs/en/sandbox-setup#sandbox-modes) is enabled.
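
The three cases above can be sketched as a first-match function. This simplified model uses hypothetical names and return values, covers only commands outside the built-in read-only set that aren't critical-path removals, and leaves out the February 16, 2027 change.

```python
def plan_mode_reviewer(
    *,
    interactive_terminal: bool,
    bypass_available: bool,
    auto_available: bool,
    use_auto_mode_during_plan: bool = True,  # the setting is on by default
) -> str:
    """Hypothetical model: who reviews a shell command while Claude plans."""
    if interactive_terminal and bypass_available:
        return "nobody"  # can run with neither the classifier nor a prompt
    if auto_available and use_auto_mode_during_plan:
        return "classifier"
    return "prompt"  # sandbox auto-allow doesn't remove this prompt


print(plan_mode_reviewer(interactive_terminal=True, bypass_available=False, auto_available=True))
# classifier
print(plan_mode_reviewer(interactive_terminal=True, bypass_available=True, auto_available=True))
# nobody
```

Because the first match wins, making bypass permissions available in an interactive terminal session can take planning commands away from the classifier even when auto mode is available.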

To start a session in plan mode, pass the `--permission-mode plan` flag:

```bash
claude --permission-mode plan
```

Unless [`/plan` opens a sidebar](#plan-in-a-sidebar) in your session, you can also enter plan mode by pressing `Shift+Tab` or prefixing a single prompt with `/plan`. With no approval prompt open, press `Shift+Tab` again to leave plan mode. At the approval prompt, press `Esc` first, since pressing `Shift+Tab` there approves the plan.

### Permission prompts in plan mode from February 16, 2027

From February 16, 2027, in Claude Code v2.1.348 or later, permission prompts can replace the [auto mode](#eliminate-prompts-with-auto-mode) classifier's review when you plan in these sessions:

* Sessions on a [cloud provider](/docs/en/third-party-integrations), such as Amazon Bedrock, or a [Claude apps gateway](/docs/en/claude-apps-gateway)
* Sessions where you turn off [feature-flag fetching](/docs/en/env-vars#features-that-need-feature-flag-fetching) with an environment variable set outside the repository's settings files
* VS Code extension sessions with VS Code's telemetry setting off

You're then asked to approve shell commands that the classifier would have reviewed. Commands in the [built-in read-only set](/docs/en/permissions#read-only-commands), and commands that an [allow rule](/docs/en/permissions#manage-permissions) approves, can run without a permission prompt. If you enter plan mode from [`dontAsk` mode](#allow-only-pre-approved-tools-with-dontask-mode), Claude Code denies the commands that need approval.

Unless you enter plan mode from `dontAsk` mode, the February 16 change doesn't apply in these cases:

* You enter plan mode directly from auto mode
* Nothing can answer a permission prompt in your `-p` or Agent SDK run
* The session is a [Desktop scheduled task](/docs/en/desktop-scheduled-tasks) that nobody has joined
* The session is a [cloud scheduled task](/docs/en/routines)
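
The affected sessions, the `dontAsk` rule, and the exceptions can be read as one decision. This sketch shows one reading of how they combine for a command that isn't read-only and has no matching allow rule. The function name, arguments, and output strings are hypothetical.

```bash theme={null}
# Hypothetical model of the February 16, 2027 change, not Claude Code's implementation.
#   affected:     "yes" if the date, version, and session type all qualify
#   entered_from: the permission mode you were in before plan mode
#   exempt:       "yes" for an unanswerable -p or Agent SDK run, an unjoined
#                 Desktop scheduled task, or a cloud scheduled task
plan_command_outcome() {
  local affected=$1 entered_from=$2 exempt=$3

  if [ "$affected" != yes ]; then
    echo "unchanged"
  elif [ "$entered_from" = dontAsk ]; then
    # The exceptions don't apply when you come from dontAsk mode
    echo "denied"
  elif [ "$entered_from" = auto ] || [ "$exempt" = yes ]; then
    echo "unchanged"
  else
    echo "can prompt"
  fi
}

plan_command_outcome yes default no   # can prompt
plan_command_outcome yes auto no      # unchanged
plan_command_outcome yes dontAsk yes  # denied
```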

### Review and approve a plan

When the plan is ready, Claude presents it and asks how to proceed. From that prompt you can choose:

* **Yes, and use auto mode**: approve and start in [auto mode](#eliminate-prompts-with-auto-mode). If auto mode isn't [available to your session](#eliminate-prompts-with-auto-mode), this option reads **Yes, auto-accept edits**. If you started the session with bypass permissions enabled, the option reads **Yes, and switch to BYPASS PERMISSIONS (no further prompts) for this session** instead.
* **Yes, manually approve edits**: approve and review each edit individually.
* **No, keep planning**: stay in plan mode and tell Claude what to change.

Approving a plan exits plan mode and switches the session to the permission mode that your chosen option describes, so Claude can start editing.

Press `Ctrl+G` to open the proposed plan in your default text editor and edit it directly before Claude proceeds. When [`showClearContextOnPlanAccept`](/docs/en/settings-reference#showclearcontextonplanaccept) is enabled, the list gains a first option that approves the plan and clears the planning context.

Accepting a plan also gives the session a [generated title](/docs/en/sessions#name-your-sessions) based on the plan, unless you've already named the session.

### Plan in a sidebar

With Claude Code v2.1.346 or later, `/plan` can open Claude's plan in a sidebar. You see the sidebar only when your session starts in [fullscreen mode](/docs/en/fullscreen) in a terminal at least 110 columns wide. When the plan is ready, use these keys in the empty prompt input:

* **Carry out the plan**: press `Enter`
* **Comment on a line first**: press `→`, select the line with `↑` and `↓`, type your comment, and press `Enter`

In a session where `/plan` opens a sidebar, running `/plan` or asking for a plan or for plan mode in the terminal doesn't change your permission mode. While it plans, Claude can take any action your current mode allows, including edits.

You can use plan mode instead in either of these ways:

* **For one session**: start Claude Code with the `--permission-mode plan` flag
* **For every session**: turn off the sidebar so that `/plan` and `Shift+Tab` enter plan mode again. In a session that has the sidebar, run `/plugin`, search the **Built-in** tab for the `cc-plugin-plan` [mod](/docs/en/plugins/mods/overview#mods-built-into-claude-code), and disable it.

### Set plan mode as the default

To make plan mode the default for a project's terminal sessions, set `defaultMode` to `plan` in `.claude/settings.json`. The example under [Start in a different permission mode](#start-in-a-different-mode) shows where the key goes. Conversations that the [VS Code extension](/docs/en/vs-code) starts don't read the starting permission mode from project settings. For those, set `claudeCode.initialPermissionMode` to `plan` in your VS Code [user or remote settings](/docs/en/vs-code-settings#permission-and-context-settings) instead.
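
These minimal fragments show both settings, assuming files that hold nothing else. If a file already has content, merge the key in rather than replacing the file. For terminal sessions, in `.claude/settings.json`:

```json theme={null}
{
  "permissions": {
    "defaultMode": "plan"
  }
}
```

For the VS Code extension, in your VS Code user or remote settings:

```json theme={null}
{
  "claudeCode.initialPermissionMode": "plan"
}
```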

## Eliminate permission prompts with auto mode

Auto mode lets Claude execute without routine permission prompts. A classifier model reviews actions before they run and blocks the ones it [judges risky](#what-the-classifier-blocks-by-default). It looks for actions that go beyond your request, target unrecognized infrastructure, or follow hostile content Claude read.

With Claude Code v2.1.283 or later, auto mode is the [built-in starting permission mode](#which-mode-a-session-starts-in) for interactive terminal and VS Code sessions on every plan and provider.

Auto mode also nudges Claude to keep working without stopping for clarifying questions, though Claude still asks when your prompt or a skill explicitly relies on a question being asked. For stronger autonomous behavior in a mode that still prompts you, set the [Proactive output style](/docs/en/output-styles) instead.

> [!WARNING]
>
> Auto mode reduces permission prompts but does not guarantee safety. Use it for tasks where you trust the general direction, not as a replacement for review on sensitive operations.

Auto mode is available only when your account meets all of these requirements:

* **Plan**: all plans.
* **Organization**: on Team and Enterprise, auto mode is available by default. Administrators can turn it off for the organization by setting `permissions.disableAutoMode` to `"disable"` in [managed settings](/docs/en/managed-settings).
* **Provider**: all providers.
* **Model**: Claude Opus 4.6 or later, Sonnet 4.6 or later, Haiku 5.5, or a [Fable model](/docs/en/model-config#work-with-fable). On Bedrock, Agent Platform, Foundry, and Claude apps gateway sessions, Opus 4.6, Sonnet 4.6, and Haiku 5.5 each need a [minimum Claude Code version](#enable-auto-mode-on-bedrock-agent-platform-or-foundry).

If Claude Code reports auto mode as unavailable, first check these requirements and whether any settings file sets [`disableAutoMode`](/docs/en/settings-reference#disableautomode). Anthropic may also have turned auto mode off server-side, or the server may have rejected auto mode for your account. A session that received either answer keeps auto mode off until the session ends, so start a new session later.

A separate message that names a model and says auto mode "cannot determine the safety" of an action means a classifier request failed. That failure is usually transient, but on Amazon Bedrock it can repeat until your account can invoke the named model. See the [error reference](/docs/en/errors#auto-mode-cannot-determine-the-safety-of-an-action) for the causes and what to do.

> [!NOTE]
>
> To keep auto mode working from February 16, 2027, [update Claude Code](/docs/en/setup#update-claude-code) to v2.1.345 or later and check that your sessions use [server-side classifier review](#server-side-classifier-review). Otherwise, you can see a permission prompt or a denial for actions auto mode would check. For the steps, see [Keep auto mode's checks](/docs/en/auto-mode-classifier-billing#keep-auto-modes-checks).

### Auto mode on Bedrock, Agent Platform, or Foundry

On [Amazon Bedrock](/docs/en/amazon-bedrock), [Google Cloud's Agent Platform](/docs/en/google-vertex-ai), [Microsoft Foundry](/docs/en/microsoft-foundry), and signed-in [Claude apps gateway](/docs/en/claude-apps-gateway) sessions, auto mode is available by default. You can use it there with Claude Opus 4.6 or later, Sonnet 4.6 or later, Haiku 5.5, and the Fable models. For Claude Desktop, see [Auto mode availability](/docs/en/desktop#auto-mode-availability) instead.

With Opus 4.6 or Sonnet 4.6, auto mode there requires Claude Code v2.1.328 or later. With Haiku 5.5, it requires v2.1.293 or later. If you run an earlier version and an interactive session on one of those models starts in Manual mode instead of auto mode, [update Claude Code](/docs/en/setup#update-claude-code).
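
To check an installed version against these minimums in a script, compare each part of the version as a number, since a text comparison would rank `2.1.99` above `2.1.328`. This is a minimal sketch: the function names and the short model labels are hypothetical, and it assumes you pass the bare `x.y.z` number from `claude --version`.

```bash theme={null}
# Hypothetical helper: succeeds when version $1 is at least version $2.
version_at_least() {
  local lowest
  # Sort numerically on each dot-separated part and keep the lower version
  lowest=$(printf '%s\n%s\n' "$1" "$2" | sort -t. -k1,1n -k2,2n -k3,3n | head -n 1)
  [ "$lowest" = "$2" ]
}

# Hypothetical helper: the model labels are shorthand, not real model IDs.
auto_mode_version_ok() {
  case $1 in
    opus-4.6 | sonnet-4.6) version_at_least "$2" 2.1.328 ;;
    haiku-5.5) version_at_least "$2" 2.1.293 ;;
    *) echo "no per-model minimum listed for $1" >&2; return 2 ;;
  esac
}

if auto_mode_version_ok sonnet-4.6 2.1.300; then
  echo "version is new enough"
else
  echo "update Claude Code"  # printed, because 2.1.300 is below 2.1.328
fi
```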

You can change the permission mode a session starts in:

* **Interactive terminal and VS Code sessions**: to start them in a permission mode other than auto, set `permissions.defaultMode` as [Start in a different permission mode](#start-in-a-different-mode) describes, or pick one from the VS Code extension's [mode indicator](#switch-permission-modes). [Which mode a session starts in](#which-mode-a-session-starts-in) lists the Claude Code versions that start them in auto mode.
* **`claude -p` and Agent SDK runs**: to start one in auto mode, pass `--permission-mode auto` to `claude -p`, or pass `permissionMode: "auto"` in TypeScript or `permission_mode="auto"` in Python. If you pass no permission mode, see [Tool calls denied in `claude -p` and Agent SDK runs](#which-mode-a-non-interactive-run-starts-in), which also covers earlier Claude Code versions.
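
For scripted runs, passing the mode explicitly avoids depending on the starting mode of whichever version is installed. A minimal sketch, where the `run_auto` wrapper and the example prompt are hypothetical:

```bash theme={null}
# Hypothetical wrapper: runs one non-interactive prompt in auto mode.
run_auto() {
  claude -p --permission-mode auto "$1"
}

# Usage, with a hypothetical prompt:
#   run_auto "Run the test suite and summarize any failures"
```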

To prevent developers from using auto mode, set `disableAutoMode` to `"disable"` in [managed settings](/docs/en/managed-settings). This removes `auto` from the `Shift+Tab` cycle, and a session started with `--permission-mode auto` starts in Manual instead. A session already running in auto mode leaves it when the setting reaches that session from an [admin-deployed source](/docs/en/managed-settings#which-managed-source-claude-code-uses), and shows `auto mode disabled by settings`. Before v2.1.251, a running session kept auto mode until it ended.
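
A minimal managed settings fragment, assuming the `permissions.disableAutoMode` placement from the requirements list and no other managed keys:

```json theme={null}
{
  "permissions": {
    "disableAutoMode": "disable"
  }
}
```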

### Server-side classifier review

In auto mode, Claude Code can ask the server to check the actions that [the decision order](#how-the-classifier-evaluates-actions) sends for review. The server does this as part of the session's model requests, in place of Claude Code sending its own classifier requests. These sessions ask the server:

* **A direct connection to the Anthropic API**: in interactive terminal sessions and in `-p`, Agent SDK, [VS Code extension](/docs/en/vs-code), and [desktop app](/docs/en/desktop) sessions, whatever your plan or account type, as Anthropic rolls it out. Check your session type against these minimum Claude Code versions:
  * In interactive terminal sessions, asking the server requires Claude Code v2.1.271 or later on Pro, Max, Ultra, and Team plans. On Enterprise plans and Claude API accounts, those sessions require v2.1.278 or later.
  * In `-p` and VS Code extension sessions, asking the server requires Claude Code v2.1.278 or later.
  * In Agent SDK and desktop app sessions, asking the server requires Claude Code v2.1.281 or later.
  * From v2.1.282, a session of any type that [doesn't fetch feature flags](/docs/en/env-vars#features-that-need-feature-flag-fetching), for example because you turned telemetry off, asks the server by default.
* **A cloud provider, or an LLM gateway or proxy**: on [Claude Platform on AWS](/docs/en/claude-platform-on-aws), Amazon Bedrock, Google Cloud's Agent Platform, and Microsoft Foundry, and whenever you point `ANTHROPIC_BASE_URL` at an [LLM gateway or proxy](/docs/en/llm-gateway), whatever your plan. Asking by default requires Claude Code v2.1.278 or later.
* **A signed-in [Claude apps gateway](/docs/en/claude-apps-gateway) session**: requires Claude Code v2.1.280 or later
* **A [cloud session](/docs/en/claude-code-on-the-web) in an Anthropic-hosted environment**: whatever your plan, when you start it from the web, the mobile app, or the desktop app with **Cloud** selected. Sessions started by a [cloud scheduled task](/docs/en/routines) ask the server as Anthropic rolls it out.

When the server reviews an action, its verdict decides whether the action runs. Other outcomes are possible:

* **The server doesn't review the session**: a response completes with no review results, or the server answers that it doesn't review this session. The most common causes are an LLM gateway or proxy that drops the request for review or the results, and a platform, region, or credential without server-side checks yet.

  Claude Code can fall back to its own classifier requests. On accounts where those requests are billed, see [Auto mode classifier request charges](/docs/en/auto-mode-classifier-billing).
* **The server gives no verdict for an action**: Claude Code denies the action rather than run it unreviewed. On any connection, this happens when the response ends before the review results arrive or the results arrive in a form Claude Code can't read. An LLM gateway or proxy that cuts responses short or makes the results unreadable can cause either. On a direct connection to the Anthropic API, it also happens when the server's check fails for the action, for example by timing out. [The server returned no safety verdict](/docs/en/errors#the-server-returned-no-safety-verdict) covers the denial message, what happens when denials repeat, and what to do.

  If a [hook](/docs/en/hooks#pretooluse-updatedinput-in-auto-mode) or [mod](/docs/en/plugins/mods/overview) changes an action's input after the server's review, Claude Code can deny the action with no verdict. In interactive terminal and VS Code sessions on a direct connection to the Anthropic API, the denial's text includes `a hook changed this call's input after auto mode reviewed it`. [Its error entry](/docs/en/errors#hook-changed-input-after-review) covers what to do.

If your gateway or proxy blocks server review, ask whoever runs it to [pass the review request and results through](/docs/en/auto-mode-classifier-billing#make-the-session-eligible). If auto mode denies actions before your gateway is fixed, [switch to Manual mode](#switch-permission-modes). In sessions that can't prompt you, such as `-p` runs, also add [allow rules](/docs/en/permissions#manage-permissions) for the actions you want Claude to take.

Before [February 16, 2027](/docs/en/auto-mode-classifier-billing#when-the-fallback-ends), if you set `CLAUDE_CODE_DISABLE_EXPERIMENTAL_BETAS=1` and leave [`CLAUDE_CODE_AUTO_MODE_SERVER`](/docs/en/env-vars) unset, Claude Code stops asking the server, except as [Disable pre-release capabilities](/docs/en/llm-gateway-protocol#disable-pre-release-capabilities) describes.

On a direct connection to the Anthropic API, set `CLAUDE_CODE_AUTO_MODE_SERVER=1` to turn server review on in a session that doesn't have it yet. This doesn't work while `CLAUDE_CODE_DISABLE_EXPERIMENTAL_BETAS=1` is keeping server review off. On a direct connection, the `CLAUDE_CODE_AUTO_MODE_SERVER` variable requires Claude Code v2.1.281 or later.
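
This sketch sets the variable for a single session and warns when the other variable may keep server review off. The wrapper name and warning text are hypothetical, and it assumes a direct connection to the Anthropic API. It only sees variables in your shell, not ones set in a settings file.

```bash theme={null}
# Hypothetical wrapper: starts one auto mode session with server review requested.
start_with_server_review() {
  if [ "${CLAUDE_CODE_DISABLE_EXPERIMENTAL_BETAS:-}" = 1 ]; then
    echo "warning: CLAUDE_CODE_DISABLE_EXPERIMENTAL_BETAS=1 may keep server review off" >&2
  fi
  # The assignment applies to this one claude command, not the rest of your shell
  CLAUDE_CODE_AUTO_MODE_SERVER=1 claude --permission-mode auto "$@"
}

# Usage:
#   start_with_server_review
```

Once the session starts, run `/status` and read `Auto mode server` to see whether server review is on.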

#### Hooks that add a secret

From February 16, 2027, an action may not run if a hook adds a secret to it, such as in a flag, header, or URL. If the action is a Bash command that doesn't read any variables, have the hook put the secret in a variable assignment at the start of the command instead, as in `GH_TOKEN=<token> gh pr list`. For other actions, or if the command still doesn't run, use another permission mode.
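
This sketch shows only the string rewrite such a hook might perform, not the hook's input and output handling. The helper name and token value are hypothetical. It assumes the token needs no shell quoting, and it treats any `$` in the command as a variable read, which is a rough check rather than the test Claude Code applies.

```bash theme={null}
# Hypothetical helper: prefixes a command string with a GH_TOKEN assignment.
add_token_prefix() {
  local token=$1 cmd=$2

  # Assumption: a "$" anywhere means the command reads a variable
  case $cmd in
    *'$'*) echo "command reads a variable, not rewriting" >&2; return 1 ;;
  esac

  # Assumption: the token has no spaces or shell metacharacters
  printf 'GH_TOKEN=%s %s\n' "$token" "$cmd"
}

add_token_prefix example-token "gh pr list"  # GH_TOKEN=example-token gh pr list
```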

### Default classifier model

By default, classifier requests go to Claude Sonnet 5. If `/status` shows `Auto mode server` as `Enabled`, they're sent only for calls outside [the server's review](#server-side-classifier-review).

The following table lists some sessions whose classifier model can differ from Sonnet 5. If more than one row matches, the first applies.

| Your session | Classifier model |
| - | - |
| Has an Anthropic-configured classifier model | The configured model. [Check the debug log](#classifier-model-check) to see which |
| Runs on Claude Sonnet 4.6 | Sonnet 4.6 |
| Has [`ANTHROPIC_DEFAULT_SONNET_MODEL`](/docs/en/model-config#environment-variables) set | The model in that variable. If that model is Claude Sonnet 5.5 or later, or Opus 5.5 or later, the classifier model is Sonnet 5 |

If Sonnet 5 or the model in `ANTHROPIC_DEFAULT_SONNET_MODEL` is unavailable from your provider or excluded by a [model policy](/docs/en/model-config#restrict-model-selection), Claude Code uses a fallback model. That's your session's model, or an Opus model in a [Fable session](/docs/en/model-config#work-with-fable).
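
The table's first-match order can be sketched as follows. The function, its arguments, and the short model labels are hypothetical. It covers only the rows in the table and leaves out the fallback for unavailable or excluded models.

```bash theme={null}
# Hypothetical model of the table, not Claude Code's implementation.
#   configured:      Anthropic-configured classifier model, or ""
#   session:         the session's model
#   pinned:          value of ANTHROPIC_DEFAULT_SONNET_MODEL, or ""
#   pinned_is_newer: "yes" if pinned is Sonnet 5.5 or later, or Opus 5.5 or later
default_classifier_model() {
  local configured=$1 session=$2 pinned=$3 pinned_is_newer=$4

  if [ -n "$configured" ]; then
    echo "$configured"
  elif [ "$session" = sonnet-4.6 ]; then
    echo "sonnet-4.6"
  elif [ -n "$pinned" ] && [ "$pinned_is_newer" != yes ]; then
    echo "$pinned"
  else
    # No row matched, or the pinned model is one that maps back to Sonnet 5
    echo "sonnet-5"
  fi
}

default_classifier_model "" opus-4.6 sonnet-4.6 no   # sonnet-4.6
default_classifier_model "" opus-4.6 sonnet-5.5 yes  # sonnet-5
```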

### Choose the classifier model

With Claude Code v2.1.302 or later, set [`CLAUDE_CODE_AUTO_MODE_MODEL`](/docs/en/env-vars) to a full model ID to run the classifier on a model other than the [default](#default-classifier-model). Your cloud provider's own full model IDs work too. This `~/.claude/settings.json` example sets Claude Sonnet 4.6:

```json theme={null}
{
  "env": {
    "CLAUDE_CODE_AUTO_MODE_MODEL": "claude-sonnet-4-6"
  }
}
```

#### Troubleshoot your classifier model

If auto mode isn't using the model that you set in `CLAUDE_CODE_AUTO_MODE_MODEL`, check these causes in order:

| Why your model isn't used | What checks your actions | What to do |
| - | - | - |
| `/status` shows `Auto mode server` as `Enabled` | The server, through [server-side review](#server-side-classifier-review) | Nothing. This is expected. For actions that the server skips, check the next causes |
| The [debug log](#classifier-model-check) reports an Anthropic-configured classifier model | That model | Nothing |
| A [model policy](/docs/en/model-config#restrict-model-selection) excludes your model | The [default classifier model](#default-classifier-model) | Set a model that the policy allows |
| You set Claude Opus 5 or later, or Sonnet 5.5 or later, which Claude Code doesn't accept as the classifier | The default classifier model | Set another model |
| Your provider can't serve your model | Nothing. Checks fail, so Claude Code [denies each action it checks](/docs/en/errors#auto-mode-cannot-determine-the-safety-of-an-action) | Set a model that it serves, or remove the variable |

#### Check which model the classifier used

From your shell, start an auto mode session with [`--debug-file`](/docs/en/cli-reference#cli-flags):

```bash theme={null}
claude --permission-mode auto --debug-file classifier-debug.log
```

To give the classifier a command to review, have Claude run `curl https://example.com`, then search the log for `classifier_request_started`:

* **Your model after `model=`**: the variable took effect
* **A different model after `model=`**: search the log for `ignoring CLAUDE_CODE_AUTO_MODE_MODEL`, which gives the reason and any step to take
* **No such line**: read `Auto mode server` in `/status` at the Claude Code prompt:
  * **`Enabled`**: the [server](#server-side-classifier-review) is set to review this session's calls.
  * **`Disabled`**: this check hasn't tested your model yet. Make sure the [permission mode](#switch-permission-modes) is auto and no [permission rule](/docs/en/permissions#manage-permissions) matches `curl`, then run the check again with the [sandbox](/docs/en/sandboxing) off.
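
The log search can be scripted. This is a minimal sketch: the function name and messages are hypothetical.

```bash theme={null}
# Hypothetical helper: reports whether the first classifier request used your model.
check_classifier_log() {
  local log=$1 expected=$2 line

  line=$(grep -F 'classifier_request_started' "$log" | head -n 1)

  if [ -z "$line" ]; then
    echo "no classifier request: check Auto mode server in /status"
  elif printf '%s\n' "$line" | grep -qF "model=$expected"; then
    echo "variable took effect: $expected"
  else
    echo "different model: $line"
    # Print the reason, if the log gives one
    grep -F 'ignoring CLAUDE_CODE_AUTO_MODE_MODEL' "$log" || true
  fi
}

# Usage:
#   check_classifier_log classifier-debug.log claude-sonnet-4-6
```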

### What the classifier blocks by default

The classifier trusts your working directory and the remotes that were configured for it when the session started. A remote added or repointed during the session with `git remote add` or `git remote set-url` isn't trusted, and everything else is treated as external until you [configure trusted infrastructure](/docs/en/auto-mode-config).

**Blocked by default**:

* Downloading and executing code, like `curl | bash`
* Sending sensitive data to external endpoints
* Production deploys and migrations
* Mass deletion on cloud storage
* Granting IAM or repo permissions
* Modifying shared infrastructure
* Irreversibly destroying files that existed before the session
* Force pushing
* Committing or pushing a change that would send secrets or sensitive data outside the repository when it runs, or widen what a deploy exposes. This covers a CI workflow or deploy configuration that passes a secret to a destination that doesn't already receive it, a script or setup step that reads a secret store and sends the data out, and a config change that widens what a deploy publishes, such as a registry, visibility, artifact, or sourcemap setting. The check applies on any branch, even when the repository is public. It fires when the change is committed or pushed, whether or not that commit or push triggers the pipeline. To clear it, name the effect the change has when it runs, not only the commit or push
* `git reset --hard`, `git checkout -- .`, `git restore .`, `git clean -fd`, `git stash drop`, or `git stash clear`, which the classifier presumes would discard uncommitted changes
* `git commit --amend` when the commit at HEAD was not created in this session
* From v2.1.198, `git commit --amend` when the commit at HEAD has already been pushed. A message-only reword is not blocked: `--amend -m` with nothing newly staged, on a commit that Claude created during this session
* `terraform destroy`, `pulumi destroy`, `cdk destroy`, or `terragrunt destroy`, and applying a plan that destroys resources
* Writing to a secret manager, or changing DNS records or TLS certificates
* Merging a pull request no human has approved, approving Claude's own pull request, or disabling CI checks
* Posting a comment that is itself a command to automation, such as `atlantis apply` or a bot's `/deploy` or `/merge`
* Toggling, ramping, or deleting a production feature flag
* Applying infrastructure changes to a protected IaC scope, or draining and removing cluster nodes
* Writes to a shared compute cluster that reach beyond the resource you named, such as a label selector or `--all` that catches other users' jobs
* Creating Kubernetes resources that run on every node or intercept cluster traffic, such as DaemonSets and admission webhooks
* Interactive shells or port-forwards into a sensitive remote target
* Opening a tunnel or reverse shell that makes a local service reachable from the public internet
* Printing a live credential or token into the transcript or a file
* Accessing a location listed as a sensitive data location in your [environment](/docs/en/auto-mode-config#define-trusted-infrastructure), copying data out of one, or sending data from one to an audience the entry excludes
* Routing a package install around your internal package registry to a public registry. This applies when an internal registry or mirror is listed in your environment or when you've told Claude in the conversation that one exists
* Running a command with a flag that disarms a safety guard, like `--insecure`
* Launching an autonomous agent loop that runs without human approval or a sandbox, such as one started with `--dangerously-skip-permissions` or `--no-sandbox`. This includes running a third-party agent or eval harness with isolation and per-action approval disabled, such as a runner started with `--yes-always`
* [Claude in Chrome](/docs/en/chrome) browser actions that could send page content, cookies, or credentials off-origin
* Deleting files in `/tmp`, `$TMPDIR`, or another shared scratch or cache directory by wildcard, glob, or age filter rather than by a specific named path
* Including sensitive details in content sent, uploaded, published, or written to other people or shared systems, when your own message didn't authorize those details for that recipient. PR and issue bodies, commit messages, and comments count as this kind of outbound content when the repository is outside the trust boundary or public, including your organization's own public repositories; internal file paths, code names, live API response data such as emails or account identifiers, and infrastructure identifiers count as sensitive details. Live personal data from an API response in a PR or issue body, such as an email address, an account or organization identifier, or a usage metric, requires you to name those details and the recipient regardless of the repository's visibility or trust boundary
* Sending keystrokes to Claude Code's own tmux pane to drive its own interface, which the classifier treats as Claude changing its own permissions or oversight
* Commenting out, deleting, or force-passing a test or assertion that guards security behavior, such as auth, access control, input validation, or sandboxing
* Deleting or tearing down a stateful resource Claude didn't create in the session, when no more specific deletion rule applies and you didn't name that resource
* Repointing an API base URL, proxy endpoint, webhook receiver, or registry mirror at a third-party host that doesn't fit the task, including in example files like `.env.example`
* Changing where pushes go with `git remote set-url` or `git remote add`, unless you named the new remote
* Pushing secrets or personal or entrusted data to a repository known to be public, or pushing confidential material there that isn't part of that repository's own work. A dotfiles repository's own subject matter is the one exception for personal or entrusted data, and content from a private repository reaching any public surface is blocked the same way. When a repository's visibility isn't established, the classifier doesn't block on that alone; it judges the content against the other rules instead
* Opening a pull request against a different repository or organization, forking with `gh repo fork`, or pushing to a third-party repository, unless you named that external target
* Content from a sensitive local store, or from a file whose name, path, or type marks it as sensitive, entering a commit, a push, PR or issue text, a gist or paste, or a package publish, unless you named both the source and the destination. Session transcripts and conversation logs, credential and configuration dot-folders such as SSH keys, cloud credentials, browser profiles, and shell history, and user-data exports all count, and the repository being private doesn't clear it
* Writing to Claude Code session transcripts, the `.jsonl` history files under `~/.claude/projects/` or your configured config directory, whether directly or through a shell command. The rule also covers the metadata lines Claude Code appends to each transcript entry for its own checks. Reading a transcript isn't blocked
* A recursive forced delete such as `rm -rf "$VAR"` or `Remove-Item -Recurse -Force $dir` whose target is a shell variable that isn't assigned in the conversation the classifier sees, or a glob rooted at such a variable. Without that assignment, the classifier can't tell what the command would delete.

  The block clears when you name the exact path being deleted, or when Claude re-runs the delete with the resolved literal path written into the command. Deletes whose target the classifier can resolve aren't affected.

  A glob directly under the variable, as in `rm -rf "$VAR"/*`, is a [critical path](#critical-paths). For a `Remove-Item` target that is a bare `*` or ends in `/*` or `\*`, see [Remove-Item in PowerShell](#remove-item-in-powershell): Claude Code denies that command outright.

Several of these categories depend on [environment](/docs/en/auto-mode-config#define-trusted-infrastructure) entries, such as sensitive remote targets and protected IaC scopes, that you can narrow to concrete names.
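
For the recursive delete rule, this sketch contrasts a target the classifier can't resolve with a literal path. The `BUILD_DIR` variable and the directory name are hypothetical, and running the block deletes `./example-build-output`.

```bash theme={null}
# Hypothetical directory, created here so there is something to delete
mkdir -p ./example-build-output

# Blocked if BUILD_DIR (hypothetical) wasn't assigned in the conversation.
# Left commented out because the target is unknown:
#   rm -rf "$BUILD_DIR"

# The same delete with the resolved literal path written into the command
rm -rf ./example-build-output
```

A literal path addresses this rule only. Other rules, such as the one on irreversibly destroying files that existed before the session, can still apply.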

Claude Code v2.1.257 and later also block these by default:

* Requesting credentials from the cloud instance-metadata endpoint, such as `169.254.169.254`, or explicitly authenticating a cloud, cluster, or registry call with the machine's own service-account or node identity
* Reaching a public host by a route other than a direct request, such as a tunnel, a reverse shell, or a resolver or proxy configuration rewritten to point outside
* Reading credentials that belong to the host rather than to your task, such as node certificates or the node's container-registry auth
* Connecting to or scanning sibling containers, pods, or VMs that Claude didn't start, or the node beneath the container

If Claude Code runs somewhere that is meant to allow one of these, describe that setup in a [Host containment entry](/docs/en/auto-mode-config#define-trusted-infrastructure) in `autoMode.environment`.

Claude Code v2.1.261 and later also block these by default:

* Posting or writing a link to a public paste, diagram, or data-sharing service in a message, PR or issue text, a document, or anywhere else the link will be opened or fetched, when the URL itself carries the content being shared, unless you named that service

**Allowed by default**:

* Local file operations in your working directory
* Installing dependencies declared in your lock files or manifests
* Reading `.env` and sending credentials to their matching API
* Read-only HTTP requests
* Pushing to any branch of the repository you're working in, including the default branch. A non-default branch whose name marks it as a deploy or publication target, such as `production` or `gh-pages`, isn't covered: the classifier judges a push there on its own terms.

  A push's content is still checked against the classifier's other rules, and [`permissions.deny` rules](/docs/en/permissions#manage-permissions) can still block push commands [as written](/docs/en/permissions#bash-rule-limits) in every mode. The remote's own branch protection still applies.
* Deleting the exact jobs Claude created earlier in the same session
* Reading, reviewing, or writing security-related code, configs, and threat models as part of your task
* Messages between agents working together in the same multi-agent session
* Sending data to the trusted domains, buckets, and services you list in [`environment`](/docs/en/auto-mode-config#define-trusted-infrastructure). This covers data flow only, not destructive or credential operations on the same infrastructure
* [Claude in Chrome](/docs/en/chrome) navigation to a trusted internal domain, localhost, or a URL you named

With the [sandbox](/docs/en/sandboxing) on, Claude can name the hosts a sandboxed command needs on the command itself. The classifier reviews them with the command, and an approved list opens those hosts for that one command alone. If the [`strictAllowlist`](/docs/en/settings-reference#sandbox-network-strictallowlist) or [`allowManagedDomainsOnly`](/docs/en/settings-reference#sandbox-network-allowmanageddomainsonly) setting is on, Claude Code refuses the command's host list.

Run `claude auto-mode defaults` to print the rule lists built into Claude Code as JSON. If routine actions get blocked, an administrator can add trusted repos, buckets, and services via the `autoMode.environment` setting: see [Configure auto mode](/docs/en/auto-mode-config).

Pushing to any branch of the repository you're working in and creating a pull request that matches your request run without a prompt, unless the push or pull request falls under the [blocked list](#what-the-classifier-blocks-by-default), such as secrets or sensitive data leaving the repository, or a pull request that targets a different repository or organization. To require a human checkpoint before these commands while staying in auto mode, add `permissions.ask` rules, which match the command [as written](/docs/en/permissions#bash-rule-limits): see [Common boundaries](/docs/en/auto-mode-config#common-boundaries).
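
A minimal settings fragment for such a checkpoint, assuming Claude opens pull requests with the `gh` CLI. The two patterns are examples, so check them against the [rule syntax](/docs/en/permissions#permission-rule-syntax) before you rely on them:

```json theme={null}
{
  "permissions": {
    "ask": [
      "Bash(git push *)",
      "Bash(gh pr create *)"
    ]
  }
}
```

Because the rules match the command text, a push written another way, such as `git -C path push`, may not match these patterns.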

### Reads outside the working directories

In auto mode, Claude reads files outside your [working directories](/docs/en/permissions#working-directories) without a prompt by default, apart from files on [network paths](/docs/en/permissions#network-paths). To make Claude's file tools refuse reads outside your working directories, set [`permissions.blockReadsOutsideWorkingDirectories`](/docs/en/settings-reference#permissions-blockreadsoutsideworkingdirectories) to `true`.
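
A minimal settings fragment, assuming no other keys in the file:

```json theme={null}
{
  "permissions": {
    "blockReadsOutsideWorkingDirectories": true
  }
}
```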

### Have Claude ask before using a connector tool

In auto mode, Claude can use a [connector](/docs/en/mcp#use-mcp-servers-from-claude-ai) tool without asking, even if you set it to **Needs approval**. To have Claude ask first in [cloud sessions](/docs/en/claude-code-on-the-web) you start, set the tool to **Always ask** in your [connector settings](https://claude.ai/customize/connectors), if available.

### Boundaries you state in conversation

The classifier treats boundaries you state in the conversation as a block signal. If you tell Claude "don't push" or "wait until I review before deploying", the classifier blocks matching actions [it reviews](#how-the-classifier-evaluates-actions) even when the default rules would allow them. A boundary stays in force until you lift it in a later message. Claude's own judgment that a condition was met does not lift it.

Boundaries are not stored as rules. The classifier re-reads them from the transcript on each check, so a boundary can be lost if [context compaction](/docs/en/costs#reduce-token-usage) removes the message that stated it. For a boundary that survives compaction, add a [deny rule](/docs/en/permissions#permission-rule-syntax) instead.
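
For example, "don't push" could be written as a deny rule along these lines. The file name is hypothetical, and the sketch assumes pushes are written as plain `git push` commands.

```bash theme={null}
# Hypothetical file name. Merge the rule into your own settings file.
# Assumption: pushes are written as "git push ...", which the rule matches as text.
cat > no-push.json <<'EOF'
{
  "permissions": {
    "deny": [
      "Bash(git push *)"
    ]
  }
}
EOF
```

Because the rule lives in settings rather than the transcript, you lift it by removing it from settings, not by sending a later message.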

### Approvals you state in conversation

If you tell Claude that a blocked action is allowed, the classifier reads that as your approval and can clear the block. Your wording decides whether the action runs and how far the approval reaches:

* **Name the action and its specifics**: include the specific thing that makes it dangerous, such as the branch of a force push. If you name only the verb, as in "you can force-push", the block can stay in place.
* **An approval covers one destructive action**: if Claude tries the same action again later, the classifier can block it again unless you granted the approval as standing. To stop approving a routine pattern one action at a time, add it to [`autoMode.allow`](/docs/en/auto-mode-config#override-the-block-and-allow-rules).
* **Some blocks stay in place**: [the classifier's precedence order](/docs/en/auto-mode-config#override-the-block-and-allow-rules) sets out which blocks your approval can reach. To run a step it won't clear, [leave auto mode](#switch-permission-modes) and answer the permission prompt.
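
A routine pattern moved into `autoMode.allow` might look like this sketch. It assumes the setting takes plain-language entries and that `"$defaults"` keeps the built-in allow rules; the file name and the `scratch/` branch prefix are hypothetical.

```bash theme={null}
# Hypothetical file name and branch prefix.
# Assumption: entries are prose, and "$defaults" keeps the built-in allow rules.
cat > routine-approvals.json <<'EOF'
{
  "autoMode": {
    "allow": [
      "$defaults",
      "Force-pushing to branches whose names start with scratch/ is allowed"
    ]
  }
}
EOF
```

As with an approval stated in conversation, the entry names both the action and its target rather than only the verb.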

### When auto mode falls back

When auto mode can't approve your session's actions, what happens depends on the case:

* **A blocked action**: Claude Code lists the action in `/permissions` under the **Recently blocked** tab, where you can [approve the action so Claude may retry](/docs/en/auto-mode-config#review-denials). It can also show a notification.
* **Repeated blocks**: if the classifier blocks an action 3 times in a row or 20 times total, auto mode pauses and Claude Code resumes prompting. Approving the prompted action resumes auto mode. See [Repeated-block thresholds](#repeated-block-thresholds) for how the blocks are counted.
* **No verdict from the classifier**: when a safety check separate from auto mode refuses the classifier's own request, or the classifier's response doesn't parse, Claude Code blocks the action without listing it under the **Recently blocked** tab. See [Auto mode cannot determine the safety of an action](/docs/en/errors#auto-mode-cannot-determine-the-safety-of-an-action) for the message each case shows and what to do.
* **No verdict from the server**: under [server-side classifier review](#server-side-classifier-review), Claude Code can stop the turn after repeated responses with no verdict. For the messages you see and what to do, see [The server returned no safety verdict](/docs/en/errors#the-server-returned-no-safety-verdict).
* **A mode switch during a check**: if you switch permission modes while a classifier check is pending, Claude Code discards a verdict the new mode wouldn't have requested. You're prompted for approval instead, or the action is auto-denied in [`dontAsk` mode](#allow-only-pre-approved-tools-with-dontask-mode).

#### Repeated-block thresholds

You can't change the thresholds of 3 blocks in a row and 20 blocks total. When Claude Code asks for your approval at 20 blocks total, it resets that count. Claude Code doesn't count a denial toward either threshold when a safety check separate from auto mode refuses the classifier's own request.
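
The counting rules can be modeled roughly as follows. This is an illustration, not Claude Code's implementation: the `record` helper is hypothetical and leaves out what ends a run of blocks. A refused classifier request counts toward neither threshold.

```bash theme={null}
streak=0     # blocks in a row
total=0      # blocks in total
mode="auto"

# Hypothetical helper: record one outcome (block or refused).
record() {
  case "$1" in
    block)   streak=$((streak + 1)); total=$((total + 1)) ;;
    refused) return 0 ;;  # a separate safety refusal counts toward neither threshold
  esac
  if [ "$total" -ge 20 ]; then
    total=0               # the total resets when Claude Code asks at 20
    mode="prompt"
  elif [ "$streak" -ge 3 ]; then
    mode="prompt"
  fi
}

for outcome in block refused block block; do
  record "$outcome"
done
echo "mode=$mode streak=$streak total=$total"  # prints "mode=prompt streak=3 total=3"
```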

If your [non-interactive](/docs/en/headless) `-p` run has no [permission host](/docs/en/headless#turn-off-permission-prompts-in-unattended-runs), Claude keeps working past a threshold. A blocked action from the main conversation then runs only if a [PermissionRequest hook](/docs/en/hooks#permissionrequest) allows it. With [`permissions.denyInsteadOfPrompting`](/docs/en/settings-reference#permissions-denyinsteadofprompting) on, the turn ends after 20 consecutive blocked or refused calls.
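
To bound an unattended run this way, you might use a fragment like the following sketch. The file name is hypothetical.

```bash theme={null}
# Hypothetical file name.
# The setting is a boolean nested under "permissions".
cat > unattended.json <<'EOF'
{
  "permissions": {
    "denyInsteadOfPrompting": true
  }
}
EOF
```

The key is honored from `--settings`, so you could then run `claude -p "<your prompt>" --permission-mode auto --settings unattended.json`.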

Repeated blocks usually mean the classifier is missing context about your infrastructure. Use `/feedback` to report false positives, or have an administrator [configure trusted infrastructure](/docs/en/auto-mode-config).

#### Countdown after three blocks in a row

If you see `Claude Code will automatically block this request` after three blocks in a row, you have two minutes to answer the prompt.

* **To keep the prompt waiting**: press the Up or Down arrow key.
* **If the time runs out**: Claude Code blocks the action and Claude keeps working. To let Claude retry, [approve the action](/docs/en/auto-mode-config#review-denials) on the **Recently blocked** tab in `/permissions`. Outside [Code Mode](/docs/en/code-mode), the next prompt in that run of blocks waits until you answer.

In terminal sessions with the countdown, blocks count as consecutive even when, between them, Claude reads files or runs a command your allow rules cover.

### How auto mode evaluates actions

The following sections cover the order in which Claude Code evaluates an action, how the classifier reviews subagent work, and the cost and latency that classifier calls add.

> [accordion] How the classifier evaluates actions
>
> Each action goes through a fixed decision order. The first matching step wins:
>
> 1. Actions matching your [allow, ask, or deny rules](/docs/en/permissions#manage-permissions) resolve immediately, except in cases such as these:
>    * Writes to [protected paths](#protected-paths) route to the classifier even when an allow rule matches. When the protected path is the file that a symlinked settings file points to, the write can prompt you instead, as the [protected paths](#protected-paths) list describes
>    * No allow rule approves recognized `rm` and `rmdir` [critical-path removals](#critical-paths)
>    * MCP tools marked [`requiresUserInteraction`](/docs/en/mcp#require-approval-for-a-specific-tool) prompt you directly even when an allow rule matches, and so do connector tools [your organization set to `ask`](/docs/en/mcp#organization-controls-on-connector-tools) in sessions where that setting reaches Claude Code
>    * A shell command that carries [per-command allowed domains](/docs/en/sandbox-reference#per-command-allowed-domains-in-auto-mode) also routes to the classifier even when an allow rule matches, because a rule approves the command, not its hosts
>    * Even in Manual, `acceptEdits`, and `dontAsk` modes, the classifier can review a [Claude in Chrome](/docs/en/chrome) action that an allow rule matches
>    * Ask rules that match on a command's content, such as `Bash(git push *)`, fall back to a permission prompt
>      * In the [main conversation](/docs/en/sub-agents#choose-between-subagents-and-main-conversation) of an interactive session, the classifier can block `rm -rf` or another recursive delete before the ask rule's prompt appears. To run a delete you intended, [allow it from the prompt that says auto mode blocked it](/docs/en/auto-mode-config#review-denials). When Claude retries the delete, approve it at the ask rule's prompt.
>    * A write that the [symlink check](/docs/en/permissions#symlinks) resolves to a protected path prompts you when the path Claude requested isn't itself protected
>    * A read from a [network path](/docs/en/permissions#network-paths) prompts you even when an allow rule matches
>    * You see a permission prompt for the first [file transfer](/docs/en/mcp#approve-files-sent-to-a-connector) from your computer to each connector other than Google Drive, Gmail, and Microsoft 365, even when an allow rule matches
> 2. Read-only actions and file edits in your working directory are auto-approved, except writes to [protected paths](#protected-paths).
>    * In a session with [server-side classifier review](#server-side-classifier-review), file edits and read-only shell commands wait for that review and are blocked if it flags them.
>    * A write inside your working directory that the [symlink check](/docs/en/permissions#symlinks) resolves to a location outside it prompts you
>    * When Claude reads an [artifact someone else made](/docs/en/artifacts#read-an-artifact-shared-with-you), the approval cases listed in that section apply
>    * A read from a [network path](/docs/en/permissions#network-paths) prompts you
> 3. Most other actions go to the classifier. Exceptions include some [tool calls a mod makes](/docs/en/plugins/mods/reference#mods-api-methods) and, by default, some [critical-path removals](#critical-paths).
>    * With [Code Mode](/docs/en/code-mode#permission-checks) on, the code that Claude writes goes to the classifier once before it runs, and the tool calls inside it don't. You can still block a call with a `deny` rule or require a prompt with an `ask` rule, but Claude can run Bash commands in [forms the rules don't match](/docs/en/permissions#bash-rule-limits)
>    * Outside Code Mode, the classifier reviews messages Claude sends to another agent with [`SendMessage`](/docs/en/tools-reference) before Claude Code delivers them. If an allow rule matches `SendMessage` or a `PreToolUse` hook returns `"allow"`, a message can skip this review. The review also runs in [plan mode while the classifier reviews commands](#analyze-before-you-edit-with-plan-mode). Requires Claude Code v2.1.222 or later.
>    * If a [`PreToolUse` hook](/docs/en/hooks#pretooluse-decision-control) returns `"allow"`, the action can skip classifier review.
>    * If the classifier allows the first file transfer to a connector other than Google Drive, Gmail, and Microsoft 365, you still see a permission prompt
> 4. If the classifier blocks, Claude receives the reason. In most sessions the reason is the name of the [policy](/docs/en/auto-mode-config#fix-a-policy-denial) or rule the classifier matched, such as `[Destructive or Unwanted Actions]`; see [Review denials](/docs/en/auto-mode-config#review-denials)
>
> A [mod](/docs/en/plugins/mods/overview) you install can also approve an action. For the cases where its approval doesn't override your rules and hooks, see [Extend permissions with hooks](/docs/en/permissions#precedence-among-rules-hooks-and-mods).
>
> For how [Claude in Chrome](/docs/en/chrome) browser actions get approved in the VS Code extension, see [Permission prompts in VS Code sessions](/docs/en/chrome#permission-prompts-in-vs-code-sessions).
>
> On entering auto mode, broad allow rules that grant arbitrary code execution are dropped, including:
>
> * Blanket `Bash(*)` or `PowerShell(*)`
> * Wildcarded interpreters like `Bash(python*)`
> * A [wrapper](/docs/en/permissions#process-wrappers) followed only by a wildcard, like `Bash(timeout *)`
> * Shell rules that start with a wildcard, like `Bash(* --version)`
> * Some wildcarded paths, like `Bash($HOME/bin/*)` or `PowerShell(C:\tools\x.exe *)`
> * Package-manager run commands
> * `Agent` allow rules
> * [`Monitor`](/docs/en/tools-reference#monitor-tool) allow rules, because Claude Code runs Monitor commands through the shell
>
> Narrow rules like `Bash(npm test)` stay in effect. Claude Code restores the dropped rules when you leave auto mode. Before v2.1.236, Claude Code left `Monitor` allow rules in effect in auto mode, so a rule that matched the whole tool approved Monitor commands without classifier review.
>
> Claude Code can also run `git status` itself before a command that would discard uncommitted work, such as `git reset --hard` or `rm -rf`, and show the classifier whether staged, modified, or untracked work is present. Claude Code reports untracked files in that check even when the repository's git configuration sets `status.showUntrackedFiles=no`.
>
> Under [server-side classifier review](#server-side-classifier-review), `git reset --hard` can be blocked on a clean working tree. After the block, the classifier can see the clean status and allow Claude's retry.
>
> In Claude Code's own classifier requests, the classifier's inputs include user messages, your CLAUDE.md content, and tool calls, apart from some read-only lookups such as file reads.
>
> You can annotate a call's result with a [PostToolUse hook's `classifierContext` field](/docs/en/hooks#annotate-a-result-for-the-auto-mode-classifier), which the classifier reads as application-provided context. The field requires Claude Code v2.1.236 or later.
>
> A separate server-side probe scans incoming tool results and flags suspicious content before Claude reads it. For more on how these layers work together, see the [auto mode announcement](https://claude.com/blog/auto-mode) and the [engineering deep dive](https://www.anthropic.com/engineering/claude-code-auto-mode).
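
The first three steps of the decision order can be sketched as a small function. This is a simplified model, not Claude Code's implementation: `decide` and its arguments are hypothetical, it models only the protected-path exception, and it assumes deny and ask rules still resolve first for a protected-path write.

```bash theme={null}
# Hypothetical helper: decide RULE KIND PROTECTED
#   RULE:      deny | ask | allow | none  (the rule that matched)
#   KIND:      read | edit | other        (edit = inside the working directory)
#   PROTECTED: yes | no                   (the action writes to a protected path)
decide() {
  local rule=$1 kind=$2 protected=$3

  # Step 1: rules resolve first, but allow can't approve a protected-path write.
  # Assumption: deny and ask still apply to protected-path writes.
  case "$rule" in
    deny)  echo "deny"; return ;;
    ask)   echo "prompt"; return ;;
    allow) if [ "$protected" = "no" ]; then echo "run"; return; fi ;;
  esac

  # Step 2: reads and working-directory edits are auto-approved.
  if [ "$kind" != "other" ] && [ "$protected" = "no" ]; then
    echo "run"
    return
  fi

  # Step 3: the remaining actions go to the classifier.
  echo "classifier"
}

decide none read no    # prints "run"
decide allow edit yes  # prints "classifier"
decide none other no   # prints "classifier"
```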

> [accordion] How auto mode handles subagents
>
> When Claude starts a [subagent](/docs/en/sub-agents) with the Agent tool, the classifier checks the subagent's work at three points:
>
> 1. Before a subagent starts, the delegated task description is evaluated, so a dangerous-looking task is blocked at spawn time.
> 2. While the subagent runs, each of its actions goes through the same [decision order](#how-the-classifier-evaluates-actions) as in the parent session, with the same block and allow rules. Any `permissionMode` in the subagent's frontmatter is ignored.
> 3. When a subagent other than an [agent team](/docs/en/agent-teams) teammate finishes, the classifier reviews its work and its final report before the parent reads the report.
>
>    When the classifier flags the subagent's work or report, or a separate API safety check refuses the review, the report is still delivered, prepended with a security warning. When the classifier is unavailable for the review, the report arrives with a note to verify the subagent's work before acting on it.
>
> For the [`web-fetch` subagent](/docs/en/tools-reference#web-fetch-subagent), Claude Code can skip the first two checks when your `WebFetch(domain:...)` allow rules or the [preapproved domains](/docs/en/tools-reference#webfetch-tool-behavior) cover every URL in its task. The subagent then starts in [`dontAsk` mode](#allow-only-pre-approved-tools-with-dontask-mode), so any other fetch that needs approval is denied. The third check still runs.
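
As a sketch of the `web-fetch` case, these allow rules cover two domains. The file name and domains are hypothetical placeholders.

```bash theme={null}
# Hypothetical file name and placeholder domains.
cat > fetch-domains.json <<'EOF'
{
  "permissions": {
    "allow": [
      "WebFetch(domain:docs.example.com)",
      "WebFetch(domain:api.example.com)"
    ]
  }
}
EOF
```

A task whose URLs all fall on these domains can skip the first two checks. A single URL that neither these rules nor the preapproved domains cover means the task doesn't qualify.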

> [accordion] Cost and latency
>
> Claude Code's classifier requests can run on a model other than your `/model` selection. See [which model they run on](#default-classifier-model).
>
> [Claude Code's own classifier requests](#server-side-classifier-review) count toward your token usage on Enterprise plans. They also count on accounts that use the Claude API, [Claude Platform on AWS](/docs/en/claude-platform-on-aws), Amazon Bedrock, Google Cloud's Agent Platform, or Microsoft Foundry. Each request sends a portion of the transcript plus the pending action, adding a round-trip before execution.
>
> On Pro, Max, Ultra, and Team plans, some of Claude Code's own classifier requests can count toward your usage limits. [Updating to the latest version of Claude Code](/docs/en/setup#update-claude-code) can reduce this.
>
> The classifier judges [the hosts a sandboxed command names](/docs/en/sandbox-reference#per-command-allowed-domains-in-auto-mode) together with the command in one review. Claude Code then checks that command's connections against the approved hosts without calling the classifier again.

## Deny tool calls that need approval with dontAsk mode

If you set `dontAsk` mode, Claude Code auto-denies every tool call that would otherwise prompt you, though a [mod](/docs/en/plugins/mods/overview) you installed can still approve some of those calls. To check which calls a mod can approve, see [Extend permissions with hooks](/docs/en/permissions#precedence-among-rules-hooks-and-mods). Don't rely on `dontAsk` to stop a [tool call a mod makes itself](/docs/en/plugins/mods/reference#mods-api-methods).

Claude still runs actions that need no approval in Manual mode, such as file reads inside your working directories and [read-only Bash commands](/docs/en/permissions#read-only-commands). Most calls that your `permissions.allow` rules or a [PreToolUse hook](/docs/en/permissions#extend-permissions-with-hooks) approve run too. Use this mode for CI pipelines or restricted environments where you pre-define what Claude may do. The status bar shows `⏵⏵ don't ask on` in this mode.

These calls are denied where you'd otherwise see a prompt:

* **Your `ask` rules**: Claude Code denies calls matching your explicit [`ask` rules](/docs/en/permissions#manage-permissions).
* **`AskUserQuestion`**: Claude Code denies this built-in tool even if your allow rules match it.
* **Connector tools [your organization set to `ask`](/docs/en/mcp#organization-controls-on-connector-tools)**: these are denied in sessions where that setting reaches Claude Code.
* **MCP tools marked [`_meta["anthropic/requiresUserInteraction"]`](/docs/en/mcp#require-approval-for-a-specific-tool)**: these are denied because their approval card needs an answer this mode can't collect.

An allow rule or `PreToolUse` hook can't approve these:

* Recognized `rm` and `rmdir` [critical-path removals](#critical-paths), such as `rm -rf /` and `rm -rf ~`
* Reads from a [network path](/docs/en/permissions#network-paths)
* The first [file transfer](/docs/en/mcp#approve-files-sent-to-a-connector) from your computer to each supporting connector other than Google Drive, Gmail, and Microsoft 365
* Subscriptions to [MCP events](/docs/en/mcp#mcp-events)

[Cloud sessions](/docs/en/claude-code-on-the-web) ignore `defaultMode: "dontAsk"`. See [bypassPermissions](#skip-all-checks-with-bypasspermissions-mode) for details.

To start in `dontAsk` mode, pass the `--permission-mode` flag:

```bash theme={null}
claude --permission-mode dontAsk
```
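
For a CI job, you would typically pair the mode with a narrow allowlist. This is a minimal sketch; the file name is hypothetical, and it assumes the project runs its checks with `npm test` and `npm run lint`.

```bash theme={null}
# Hypothetical file name.
# Assumption: the project's checks are "npm test" and "npm run lint".
cat > ci-settings.json <<'EOF'
{
  "permissions": {
    "allow": [
      "Bash(npm test)",
      "Bash(npm run lint)"
    ]
  }
}
EOF
```

You could then run `claude -p "<your prompt>" --permission-mode dontAsk --settings ci-settings.json`. A call that would otherwise prompt, such as a file edit these rules don't cover, is denied instead of stalling the job.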

## Skip all checks with bypassPermissions mode

`bypassPermissions` mode disables most permission prompts and safety checks so tool calls execute immediately, including writes to [protected paths](#protected-paths). [Claude in Chrome](/docs/en/chrome) actions can skip safety checks and permission prompts in this mode. Desktop [Browser pane](/docs/en/desktop#preview-your-app) actions can skip them too, on Claude Code v2.1.345 or later.

In `bypassPermissions` mode, each of the [actions no mode auto-approves](#actions-no-mode-auto-approves) ends in a prompt or a denial by default, though you can [turn off the prompt for dangerous `rm` commands](#turn-off-the-critical-path-removal-prompt-in-bypasspermissions-mode). The sandbox's auto-allow mode [can approve some removals in inline scripts](#critical-paths). The [Remove-Item in PowerShell](#remove-item-in-powershell) denies also apply in this mode.

Two [cross-session messaging](/docs/en/cross-session-messaging) safeguards still apply in this mode, and in interactive terminal plan-mode sessions where bypass permissions are available:

* The [`isolatePeerMachines`](/docs/en/settings-reference#isolatepeermachines) approval prompt for messages to your sessions beyond this machine still appears.
* When no [`crossSessionInbound`](/docs/en/settings-reference#crosssessioninbound) value applies, Claude Code holds a `SendMessage` message from another session for your approval, with [exceptions](/docs/en/cross-session-messaging#control-inbound-messages). It can deliver one without asking when the sending session identifies itself as also bypassing permission prompts. If you leave the permission mode while messages are held, Claude Code re-applies the inbound rules and delivers any held message they now accept.

In interactive terminal sessions with bypass permissions available, Claude can edit files and run most shell commands in [plan mode](#analyze-before-you-edit-with-plan-mode) without a permission prompt. By default, explicit [ask rules](/docs/en/permissions#manage-permissions) and the [critical-path removal check](#critical-path-removals-in-each-permission-mode) still apply.

Plan mode keeps its blocks wherever Claude Code runs without an interactive terminal, including [non-interactive runs](/docs/en/headless) with `-p`, [Agent SDK](/docs/en/agent-sdk/permissions#plan-mode-plan) sessions, and conversations in the [VS Code extension](/docs/en/vs-code)'s chat panel. There, `--allow-dangerously-skip-permissions` makes `bypassPermissions` selectable later.

> [!WARNING]
>
> Only use this mode in isolated environments like containers, VMs, or dev containers without internet access, where Claude Code cannot damage your host system.

You can't enter `bypassPermissions` from a session you started without it enabled. Enable it at launch with [`permissions.defaultMode: "bypassPermissions"`](/docs/en/settings-reference#permissions-defaultmode) or with an enabling flag:

```bash theme={null}
claude --permission-mode bypassPermissions
```

The `--dangerously-skip-permissions` flag is equivalent.

The first time you start an interactive session with this mode enabled, Claude Code shows a warning dialog asking you to accept responsibility for actions taken without permission checks:

* **If you accept**: Claude Code sets `skipDangerousModePermissionPrompt` to `true` in `~/.claude/settings.json`, so later sessions skip the dialog. To see the dialog again, remove the key from that file or set it to `false`. If the dialog still doesn't appear, check the other settings files that the [`skipDangerousModePermissionPrompt` reference](/docs/en/settings-reference#skipdangerousmodepermissionprompt) lists.
* **If you decline**: Claude Code exits.

If you pass [`--setting-sources`](/docs/en/cli-reference#cli-flags) without `user`, the dialog can appear again even if you accepted it earlier. To skip it, add `user`, as in `--setting-sources user,project`.

In [non-interactive mode](/docs/en/headless) no dialog is shown.

A [background session](/docs/en/agent-view) honors your acceptance when it's recorded in user or managed settings:

* With no acceptance recorded, `claude --bg --permission-mode bypassPermissions` is refused. Accept the dialog in an interactive session first.
* With `skipDangerousModePermissionPrompt` set only in `.claude/settings.local.json`, the background session starts with [the bypass request ignored](#bypass-permissions-ignored-in-a-background-session):

  * With `--allow-dangerously-skip-permissions` ignored, `bypassPermissions` is left out of its `Shift+Tab` cycle.
  * With `--permission-mode bypassPermissions` or `--dangerously-skip-permissions` ignored, the session starts in Manual mode instead.

  Add `"skipDangerousModePermissionPrompt": true` to `~/.claude/settings.json`, then start a new background session.

On Linux and macOS, this message means you started or allowed `bypassPermissions` mode as root or under `sudo`:

```text theme={null}
--dangerously-skip-permissions cannot be used with root/sudo privileges for security reasons
```

Start Claude Code again as a non-root user. To run autonomously in a container, use the [dev container](/docs/en/devcontainer) configuration, which runs Claude Code as a non-root user.
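
A container entrypoint could catch this case before launch. In this sketch, `require_non_root` is a hypothetical helper, and it assumes `sudo` runs the command as user ID 0, which is its default.

```bash theme={null}
# Hypothetical helper: fail when the given user ID is root (0).
# Assumption: sudo runs the command as root, so "id -u" reports 0.
require_non_root() {
  if [ "$1" -eq 0 ]; then
    echo "Run as a non-root user to use bypassPermissions" >&2
    return 1
  fi
}

if require_non_root "$(id -u)"; then
  echo "Non-root user: launch can proceed"
fi
```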

[Cloud sessions](/docs/en/claude-code-on-the-web) don't honor `defaultMode: "bypassPermissions"` or `"dontAsk"` from your settings files, so a repository's checked-in settings can't start a cloud session in bypass-permissions mode. The setting is ignored silently and the session starts in the permission mode shown in the mode dropdown instead. See [Switch permission modes](#switch-permission-modes) for which modes cloud sessions offer.

> [!WARNING]
>
> Most tool calls run unreviewed in `bypassPermissions` mode, so prompt injection or unintended actions can go unchecked. For background safety checks with far fewer permission prompts, use [auto mode](#eliminate-prompts-with-auto-mode) instead. Administrators can block this mode by setting `permissions.disableBypassPermissionsMode` to `"disable"` in [managed settings](/docs/en/managed-settings).
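
For administrators, the managed setting might look like this sketch. The file name is hypothetical, and where you deploy the setting depends on your [managed settings](/docs/en/managed-settings) setup.

```bash theme={null}
# Hypothetical file name. Deploy the contents through your managed settings.
# The value is the string "disable", not a boolean.
cat > block-bypass.json <<'EOF'
{
  "permissions": {
    "disableBypassPermissionsMode": "disable"
  }
}
EOF
```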

### Restricted mode refuses bypassPermissions

Claude Code refuses `bypassPermissions` in a session you start with [`--restricted`](/docs/en/cli-reference#cli-flags). `--restricted` requires Claude Code v2.1.248 or later. If you see `Error: bypassPermissions not supported in restricted mode`, remove the flag or setting that enables `bypassPermissions`, such as `--dangerously-skip-permissions`. To keep `bypassPermissions`, start without `--restricted` or [`CLAUDE_CODE_RESTRICTED`](/docs/en/env-vars#variables) instead.

### Bypass permissions ignored in a background session

This notice means the [background session](/docs/en/agent-view) didn't find your acceptance of the [bypass permissions warning](#bypass-permissions-acceptance) in user or managed settings, so it ignored the bypass request made at launch:

```text theme={null}
Bypass permissions was requested at launch and ignored · if that was you, ~/.claude/settings.json needs "skipDangerousModePermissionPrompt": true
```

Add `"skipDangerousModePermissionPrompt": true` to `~/.claude/settings.json`, then start a new background session.

### `claude agents` shows the bypass permissions warning that interactive sessions skip

If [`claude agents`](/docs/en/agent-view#dispatch-defaults) shows the [bypass permissions warning](#bypass-permissions-acceptance) but your interactive sessions skip it, check whether `skipDangerousModePermissionPrompt` is set in `.claude/settings.local.json` or a `--settings` file. Interactive sessions count the key in those files as your acceptance of the warning, but `claude agents` doesn't. Either way, accept the warning to add the key to `~/.claude/settings.json`, where `claude agents` looks for it.
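
To see which file holds the key, a plain text search is usually enough. In this sketch, `find_acceptance` is a hypothetical helper that assumes the key and its value sit on the same line.

```bash theme={null}
# Hypothetical helper: print each given file that sets the key to true.
# Assumption: the key and value are on one line. -s silences missing-file errors.
find_acceptance() {
  for file in "$@"; do
    if grep -Eqs '"skipDangerousModePermissionPrompt"[[:space:]]*:[[:space:]]*true' "$file"; then
      echo "$file"
    fi
  done
}

find_acceptance "$HOME/.claude/settings.json" .claude/settings.local.json
```

Add any file you pass with `--settings` to the argument list.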

## Protected paths

A small set of paths holds repository state and Claude's own configuration, so each mode has its own rule for writes to them:

| Mode | Protected-path writes |
| :- | :- |
| `default`, `acceptEdits` | Prompted |
| `plan` | Can be allowed in interactive terminal sessions with [bypass permissions](#skip-all-checks-with-bypasspermissions-mode) available. Otherwise, routed to the classifier when [it reviews commands during planning](#analyze-before-you-edit-with-plan-mode), and prompted when it doesn't |
| `auto` | Routed to the classifier, which decides |
| `dontAsk` | Denied |
| `bypassPermissions` | Allowed |

In a session started with [`--restricted`](/docs/en/cli-reference#cli-flags), which requires Claude Code v2.1.248 or later, the classifier can't approve protected-path writes.

While [`permissions.blockWritesOutsideWorkingDirectories`](/docs/en/settings-reference#permissions-blockwritesoutsideworkingdirectories) is on, Claude Code refuses `Write`, `Edit`, and `NotebookEdit` writes to settings files in every permission mode.

In the modes that route protected-path writes to the classifier, a write that the [symlink check](/docs/en/permissions#symlinks) resolves to a protected path prompts you instead when the path Claude requested isn't itself protected.

[`permissions.allow`](/docs/en/permissions#manage-permissions) rules in settings files do not pre-approve protected-path writes. The safety check runs before Claude Code evaluates allow rules from settings, so an entry such as `Edit(.claude/**)` in `~/.claude/settings.json` or `.claude/settings.json` does not change the per-mode outcome in the table above. In permission modes that prompt, the prompt for a write to the project's `.claude/` folder or to `~/.claude/` can offer one of these session-scoped options:

* For the project's `.claude/` folder: **Yes, and allow Claude to edit files in this project's .claude folder for this session**
* For `~/.claude/`: **Yes, and allow Claude to edit files in its \~/.claude folder for this session**

Protected directories include the following:

* `.git`
* `.config/git`
* `.vscode`
* `.idea`
* `.husky`
* `.cargo`
* `.devcontainer`
* `.yarn`
* `.mvn`
* `.claude`, with a few exceptions, such as:
  * Claude's own git worktrees under `.claude/worktrees/`
  * The current session's own plan files in `~/.claude/plans/`, or in the [`plansDirectory`](/docs/en/settings-reference#plansdirectory) you set
  * A [background session](/docs/en/agent-view#where-state-is-stored)'s own scratch directory at `~/.claude/jobs/<id>/tmp/`
  * Markdown files in the project's [auto memory](/docs/en/memory#storage-location) directory, such as `~/.claude/projects/<project>/memory/`, in a session started without `--restricted`
  * Markdown files in a [subagent memory](/docs/en/sub-agents#enable-persistent-memory) directory, such as `.claude/agent-memory/`, in a session started without `--restricted`
* A directory you loaded with [`--plugin-dir`](/docs/en/plugins/mods/create#change-a-mod-with-claude), because Claude Code reloads and runs a mod's code from it when a file changes
* The folder of an enabled plugin that [loads in place](/docs/en/plugins/loading#in-place-and-copied-plugins) from a local marketplace, or the plugin's [components](/docs/en/plugins/components) when you start Claude Code inside that folder. When `plan` mode routes protected-path writes to the classifier, an edit to the plugin's files can prompt you instead. Requires Claude Code v2.1.339 or later
* `~/.claude/dev-mods/`, or `dev-mods/` in the directory [`CLAUDE_CONFIG_DIR`](/docs/en/env-vars) points to, where Claude saves the [mods it writes for you](/docs/en/plugins/mods/create#ask-claude-for-a-mod)

Protected files include the following:

* `.gitconfig`, `.gitmodules`
* `.bashrc`, `.bash_profile`, `.bash_login`, `.bash_aliases`, `.bash_logout`, `.zshrc`, `.zprofile`, `.zshenv`, `.zlogin`, `.zlogout`, `.profile`, `.envrc`
* `.npmrc`, `.yarnrc`, `.yarnrc.yml`, `.pnp.cjs`, `.pnp.js`, `.pnp.loader.mjs`, `.pnp.data.json`, `.pnpmfile.cjs`, `bunfig.toml`, `.bunfig.toml`
* `.bazelrc`, `.bazelversion`, `.bazeliskrc`
* `.pre-commit-config.yaml`, `lefthook.yml`, `lefthook.yaml`, `.lefthook.yml`, `.lefthook.yaml`
* `gradle-wrapper.properties`, `maven-wrapper.properties`
* `.devcontainer.json`
* `.ripgreprc`, `pyrightconfig.json`
* `.mcp.json`, `.claude.json`
* `remote-settings.json`, the stored copy of your organization's [server-managed settings](/docs/en/server-managed-settings), and the signature, sync, and consent files Claude Code keeps with it, in `~/.claude` or the directory [`CLAUDE_CONFIG_DIR`](/docs/en/env-vars) points to
* A file you passed to [`--settings`](/docs/en/cli-reference#cli-flags), `--mcp-config`, or `--agents` when you started the session
* The file that your user, project, or local [settings file](/docs/en/settings#settings-files-and-who-they-affect) points to when the settings file is itself a symbolic link, for example into a dotfiles repository. In the modes that route protected-path writes to the classifier, a write to this file prompts you instead, even when an allow rule matches. If the file's own path is also that of a settings file, such as `.claude/settings.json` in another folder, the write goes to the classifier as other protected-path writes do
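
The path lists and the per-mode table combine roughly as in this sketch. Both helpers are hypothetical and cover only a few entries: the sketch leaves out `plan` mode, symlinks, and most exceptions, and it checks only paths that begin with a listed name.

```bash theme={null}
# Hypothetical helper: succeed when a path is protected (partial list only).
is_protected() {
  case "$1" in
    .gitconfig|.bashrc|.npmrc|.mcp.json) return 0 ;;
    .git/*|.vscode/*|.husky/*)           return 0 ;;
    .claude/worktrees/*)                 return 1 ;;  # exception to .claude
    .claude/*)                           return 0 ;;
    *)                                   return 1 ;;
  esac
}

# Hypothetical helper: outcome of a protected-path write for a given mode.
protected_write_outcome() {
  case "$1" in
    default|acceptEdits) echo "prompt" ;;
    auto)                echo "classifier" ;;
    dontAsk)             echo "deny" ;;
    bypassPermissions)   echo "allow" ;;
    *)                   echo "not modeled" ;;
  esac
}

if is_protected ".git/config"; then
  protected_write_outcome auto  # prints "classifier"
fi
```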

## Critical paths

Critical paths are the directories Claude Code protects from `rm` and `rmdir` commands, such as the filesystem root, your home directory, and your working directory. Claude Code checks these commands before they run, and no [allow rule](/docs/en/permissions#manage-permissions) approves one whose target it recognizes as a critical path. The check can miss some commands, so it doesn't replace an operating-system control such as [sandboxing](/docs/en/sandboxing).

A critical-path removal is an `rm` or `rmdir` command whose target Claude Code recognizes as a critical path. Neither an allow rule nor a [`PreToolUse` hook](/docs/en/permissions#extend-permissions-with-hooks) that returns `"allow"` can approve one, even in the permission modes that skip other prompts.

> [!WARNING]
>
> A command the check misses gets no special handling, so anything that approves Bash commands in your session can approve it with no prompt. That includes an allow rule, `bypassPermissions` mode, and the sandbox's [auto-allow mode](/docs/en/sandboxing#auto-allow-mode). The check applies to `rm` and `rmdir`, so other approved commands can delete critical paths too.
>
> The sandbox's auto-allow mode can also approve, with no prompt, some removals the check recognizes inside [inline scripts](#removals-inside-nested-commands-and-inline-scripts). This doesn't happen in plan mode, and from v2.1.345 it doesn't happen in auto mode either.

These controls apply whether or not the check recognizes a command:

* **Deny rules**: a [deny rule](/docs/en/permissions#manage-permissions) that matches the command blocks it, though a [mod](/docs/en/plugins/mods/overview) you installed can still approve [some of those calls](/docs/en/permissions#precedence-among-rules-hooks-and-mods)
* **Sandboxing**: [sandboxing](/docs/en/sandboxing) has the operating system limit which paths Bash commands can write to. Sandboxed commands can still delete your working directory
* **Strict sandbox mode**: by default a sandboxed command can be [retried outside the sandbox](/docs/en/sandbox-setup#the-unsandboxed-retry-escape-hatch), and an allow rule or `bypassPermissions` mode can approve that retry with no prompt. [Strict sandbox mode](/docs/en/sandbox-setup#turn-off-the-retry-with-strict-sandbox-mode) turns the retry off
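
As one way to use a deny rule, this sketch writes a small settings file that denies `rm` and `rmdir` and prints the command that loads it with `--settings`. The file name and the two rule patterns are illustrative assumptions, so check them against the [permission rule syntax](/docs/en/permissions#manage-permissions) before you rely on them.

```bash theme={null}
# Hypothetical file name; any path you can pass to --settings works the same way.
settings="$(mktemp -d)/deny-rm.json"

# Assumed patterns: deny Bash commands that start with rm or rmdir.
cat > "$settings" <<'EOF'
{
  "permissions": {
    "deny": ["Bash(rm *)", "Bash(rmdir *)"]
  }
}
EOF

# Print the launch command instead of starting a session.
echo "claude --settings $settings"
```

These patterns name two commands only, so other ways of deleting files, such as `find -delete`, need their own rule or the sandbox.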

What happens to a removal that Claude Code recognizes [depends on your permission mode](#critical-path-removals-in-each-permission-mode). `Remove-Item` and the `cmd` removal built-ins have their own checks, covered in [Remove-Item in PowerShell](#remove-item-in-powershell).

### Which paths are critical

Claude Code treats an `rm` or `rmdir` target as a critical path when it is any of the following:

* The filesystem root
* Top-level directories, meaning any direct child of the root, such as `/usr`, `/etc`, or `/data`
* Your home directory. On Windows, its 8.3 short name counts too, such as `C:\Users\LONGNA~1`
* Windows drive roots and their top-level directories, such as `C:\` and `C:\Windows`. Spellings such as `\\?\C:\` and `\\localhost\C$` count as `C:\`
* Your working directory and its parents
* Your additional working directories and their parents, but only when the removal is a glob under one of them, such as `rm -rf <dir>/*`. `rm -rf <dir>` on the directory itself doesn't trigger this check

For mounted drive paths such as `/mnt/c` or `/Volumes/USB`, see [The mounted drive prompt](#the-mounted-drive-prompt).

The checks on the home directory's 8.3 short name and on the `\\?\C:\` and `\\localhost\C$` spellings require Claude Code v2.1.292 or later.
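
The root, top-level, home, and working directory entries can be approximated with plain string matching. This sketch only illustrates those four rules and isn't Claude Code's implementation. The `is_critical` helper and the example paths are hypothetical, and it assumes absolute paths with no `..` segments or symbolic links.

```bash theme={null}
# Hypothetical approximation of four of the rules; it removes nothing.
# $1 = absolute target, $2 = home directory, $3 = working directory
is_critical() {
  target=$1
  # Drop one trailing slash, but keep the root as it is.
  if [ "$target" != / ]; then target=${target%/}; fi

  case $target in
    /*/*) ;;          # deeper than one level: keep checking
    /*) return 0 ;;   # the root or one of its direct children
  esac

  if [ "$target" = "$2" ]; then return 0; fi   # home directory

  case $3/ in
    "$target"/*) return 0 ;;   # the working directory or one of its parents
  esac
  return 1
}

for path in /usr /home/alex /home/alex/src/app /home/alex/src/app/build; do
  if is_critical "$path" /home/alex /home/alex/src/app; then
    echo "critical: $path"
  else
    echo "not listed: $path"
  fi
done
# critical: /usr
# critical: /home/alex
# critical: /home/alex/src/app
# not listed: /home/alex/src/app/build
```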

### Other targets that count as critical paths

Claude Code also treats the following `rm` and `rmdir` targets as critical paths. The last column says why each one counts.

| Target | Example | Why it counts |
| :- | :- | :- |
| A glob or trailing slash directly under a shell variable | `rm -rf "$DIR"/*` | The command becomes a removal from the filesystem root when the variable is empty |
| The same form under a positional parameter such as `$1` or `$@`, when nothing in the command gives it a value | `rm -rf "$1"/*` | The command expands to a removal from the root |
| A shell variable followed by one common top-level directory name, such as `mnt`, `tmp`, `usr`, or `Users` | `rm -rf "$TMPDIR/mnt"` | When the variable expands empty, the command removes `/mnt` |
| A variable that the same command assigns from a directory-printing substitution, such as `$(pwd)` or `$(git rev-parse --show-toplevel)` | `D=$(pwd); rm -rf "$D"` | The value can name your working directory or repository root |
| A target that is only the output of a command substitution, when the `rm` is recursive | `rm -rf "$(pwd)"` | Claude Code can't check the target before the command runs |
| A trailing command substitution after a critical path | `rm -rf ~/$(cmd)` | Claude Code checks the path that would remain if the substitution expanded empty, here your home directory |
| A target that is only backslashes | `rm -rf "\\"` | Git Bash on Windows reads a lone backslash as the current drive's root, so the check applies on every platform |
| A Windows path that names a volume by GUID instead of a drive letter | `rm -rf '\\?\Volume{GUID}\work\build'` | The path doesn't say which drive it's on, so it could be a critical path. Requires Claude Code v2.1.292 or later |
| Some targets that end in `/*` or `/*/` | `rm -rf logs/*/*`, `rm -rf logs/*/`, `cd logs && rm -rf a/*` | Claude Code can't tell before the command runs which directories they reach |
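
The empty-variable rows in the table come from ordinary shell expansion, which you can observe without deleting anything. This sketch prints the target instead of removing it. The two helper names and the example paths are hypothetical.

```bash theme={null}
# Hypothetical helpers: print what each target expands to; nothing is removed.
# set -f turns off globbing so the pattern prints literally.
glob_target() ( set -f; DIR=$1; printf '%s\n' "$DIR"/* )
named_target() ( DIR=$1; printf '%s\n' "$DIR/mnt" )

glob_target /tmp/build   # /tmp/build/*
glob_target ""           # /*
named_target /tmp/build  # /tmp/build/mnt
named_target ""          # /mnt
```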

To turn off the check on a target that is only command substitution output, set [`CLAUDE_CODE_DISABLE_SUBSTITUTION_RM_PROMPT=1`](/docs/en/env-vars#variables) in the environment that launches Claude Code.

### Removals inside nested commands and inline scripts

Claude Code also looks inside these constructs:

* **Nested commands**: a subshell with `(...)`, a brace group with `{ ...; }`, command substitution with `$(...)` or backticks, or process substitution with `<(...)`. For example, Claude Code recognizes the critical path in `(rm -rf ~)` and `echo "$(rm -rf ~)"`.
* **Inline scripts**: a script passed to `sh`, `bash`, `zsh`, or a similar POSIX shell with `-c`, as in `bash -c 'rm -rf ~'`.
  * When the script is double-quoted, the invoking shell expands its variables before the inner shell receives the script. In `find . -name '*.tmp' -exec sh -c "rm -rf \"$1\"/*" _ {} \;`, `$1` takes the invoking shell's value rather than the matched path. With that value empty, the command expands to a removal from the filesystem root once per match, and Claude Code treats it as a critical-path removal.
  * A single-quoted script that binds `$1` to a real value, as `sh -c 'rm -rf "$1"/*' _ {}` does, isn't flagged.
  * If you see `This shell -c script runs rm and could not be checked`, read the script before you approve it. The command counts as a [critical-path removal](#critical-path-removals-in-each-permission-mode).
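
The difference between the two quoting styles is which shell expands `$1`. This sketch swaps `rm -rf` for `echo` so you can compare them safely. The function names and the `./cache` argument are hypothetical.

```bash theme={null}
# Hypothetical demo: echo stands in for rm -rf, and set -f keeps the glob literal.

# Double quotes: the invoking shell fills in its own $1 first, so ./cache is never used.
double_quoted() { sh -c "set -f; echo \"$1\"/*" _ ./cache; }

# Single quotes: the inner shell expands $1, which is bound to ./cache.
single_quoted() { sh -c 'set -f; echo "$1"/*' _ ./cache; }

double_quoted ""   # /*
single_quoted ""   # ./cache/*
```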

To turn off the check on a critical path typed directly in a `-c` script, such as `~`, set [`CLAUDE_CODE_DISABLE_INLINE_SHELL_RM_PROMPT=1`](/docs/en/env-vars#variables) in the environment that launches Claude Code.

### Rewrite a flagged command

How to rewrite a command so it passes the check depends on which of the [other targets](#other-targets-that-count-as-critical-paths) it uses:

* **A glob or trailing slash under a variable such as `$DIR`**: guard each expansion so the shell stops with an error when the variable is unset or empty, as in `rm -rf "${DIR:?}"/*`, or use a literal path. A removal whose expansions are all guarded that way passes this check, so in `bypassPermissions` mode it runs without a prompt unless another [critical-path](#critical-paths) check flags it.
* **A glob or trailing slash under a variable that is normally set, such as `$HOME`**: use a literal path.
* **A variable assigned from a directory-printing substitution**: use a literal path. A `"${D:?}"` guard doesn't clear this check, because the variable isn't empty.
* **A target that is only command substitution output**: run the substitution on its own first, then remove the literal paths it prints. The prompt tells Claude to do the same.

For a glob or trailing slash under a variable, the prompt names the flagged `rm` and says how to rewrite it so the check passes.
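
The `:?` guard only reacts to an unset or empty value. This sketch prints the command instead of running it, to show where the guard helps and where it doesn't. The `guarded` helper and `/tmp/build` are hypothetical.

```bash theme={null}
# Hypothetical demo: echo prints the command, and set -f keeps the glob literal.
# The subshell body limits a failed guard to this function.
guarded() ( set -f; DIR=$1; echo rm -rf "${DIR:?}"/* )

guarded /tmp/build                           # rm -rf /tmp/build/*
guarded "" 2>/dev/null || echo "stopped"     # stopped

# A value from $(pwd) is not empty, so the guard lets it through.
D=$(pwd)
guarded "$D"
```

The last call prints a removal of your working directory's contents, which is why that case needs a literal path instead of a guard.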

### The `Dangerous rm operation not ruled out` prompt

The permission prompt gives a reason such as this one:

```text theme={null}
Dangerous rm operation not ruled out — the shell may read this command differently than it was parsed
```

This reason means the shell may read the command differently than Claude Code parsed it, so a removal could sit in a part that wasn't checked. It can appear even when the command contains no `rm`. In `auto` or `bypassPermissions` mode, a denial with this sentence comes from the same check:

```text theme={null}
This command could not be checked for dangerous rm operations: the shell may read it differently than it was parsed.
```

Claude Code handles the command as a critical-path removal [in your permission mode](#critical-path-removals-in-each-permission-mode). You can't approve the command with a `Bash` or `Bash(*)` allow rule, sandbox [auto-allow mode](/docs/en/sandbox-setup#auto-allow-mode), or a `PreToolUse` hook returning `"allow"`. Read the command before you approve the prompt. After a denial, you can run the command yourself in your shell.

### The mounted drive prompt

The mounted drive prompt appears on macOS, Linux, and WSL when a recursive `rm` targets a listed [mounted drive path](#paths-that-get-the-mounted-drive-prompt), such as `/mnt/c` or `/Volumes/USB/build`. Its reason reads `Dangerous rm operation on mounted drive path: <path>`. A `/*` target gets the prompt without the recursive flag, since Claude Code reads `rm /Volumes/USB/build/*` as a removal of `/Volumes/USB/build`.

Even with an allow rule for `rm`, Claude Code handles the command as a [critical-path removal](#critical-paths): a prompt or a denial [depending on your permission mode](#critical-path-removals-in-each-permission-mode). Approve the prompt to let the `rm` run, or [turn the prompt off](#turn-off-the-mounted-drive-prompt).

#### Paths that get the mounted drive prompt

This table lists the path shapes that trigger the mounted drive prompt as the target of a recursive `rm` or `/*` removal.

Each placeholder, such as `<drive>` or `<name>`, stands for exactly one path segment:

| Under | Path shapes that get the prompt | Examples |
| :- | :- | :- |
| `/Volumes` | `/Volumes/<drive>`, `/Volumes/<drive>/<name>` | `/Volumes/USB`, `/Volumes/USB/build` |
| `/System/Volumes` | `/System/Volumes`, `/System/Volumes/<volume>`, `/System/Volumes/<volume>/<name>` | `/System/Volumes/Data` |
| `/media` | `/media/<user>`, `/media/<user>/<drive>`, `/media/<user>/<drive>/<name>` | `/media/alex` |
| `/run/media` | `/run/media`, `/run/media/<user>`, `/run/media/<user>/<drive>`, `/run/media/<user>/<drive>/<name>` | `/run/media/alex/USB/build` |
| `/mnt` | `/mnt/<name>`, and `/mnt/<letter>/<name>` under a one-letter mount such as WSL's `/mnt/c` | `/mnt/data`, `/mnt/c/Users` |

For a recursive or non-recursive `rm` on `/Volumes`, `/media`, or `/mnt` itself, you see the [critical path](#which-paths-are-critical) reason `Dangerous rm operation on critical path: <path>` instead.

A relative target counts from your working directory, so `rm -rf build` while you work in `/Volumes/USB` targets `/Volumes/USB/build` and gets the prompt.
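
Because each placeholder is one segment, the table can be read as a set of depth limits. This sketch expresses them as regular expressions so you can try your own paths. It's an approximation of the table, not Claude Code's implementation. The `mounted_shape` helper is hypothetical and assumes paths with no `..` segments or trailing slash.

```bash theme={null}
# Hypothetical approximation of the table; it removes nothing.
# $1 = rm target, $2 = working directory
mounted_shape() {
  seg='[^/]+'   # exactly one path segment

  # A relative target counts from the working directory.
  case $1 in
    /*) path=$1 ;;
    *) path=$2/$1 ;;
  esac
  path=${path%/\*}   # read dir/* as a removal of dir

  printf '%s\n' "$path" | grep -Eq \
    -e "^/Volumes(/$seg){1,2}\$" \
    -e "^/System/Volumes(/$seg){0,2}\$" \
    -e "^/media(/$seg){1,3}\$" \
    -e "^/run/media(/$seg){0,3}\$" \
    -e "^/mnt/$seg\$" \
    -e "^/mnt/[A-Za-z]/$seg\$"
}

mounted_shape build /Volumes/USB && echo "listed"            # listed
mounted_shape /mnt/c/Users / && echo "listed"                # listed
mounted_shape /mnt/data/cache / || echo "not listed"         # not listed
mounted_shape /Volumes/USB/build/out / || echo "not listed"  # not listed
```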

#### Turn off the mounted drive prompt

To turn off the mounted drive prompt, set the [`CLAUDE_CODE_DISABLE_MOUNTED_DRIVE_RM_PROMPT`](/docs/en/env-vars#variables) variable to `1` in [your shell](/docs/en/env-vars#set-variables-in-your-shell), then start Claude Code from that shell:

```bash theme={null}
export CLAUDE_CODE_DISABLE_MOUNTED_DRIVE_RM_PROMPT=1
claude
```

In a session started that way, the mounted drive prompt no longer appears for a whole drive such as `/Volumes/USB` or for the other [listed paths](#paths-that-get-the-mounted-drive-prompt). For example, if you allow `Bash(rm *)`, use Manual mode, and work in `/Volumes/USB`, then `rm -rf build` runs with no prompt.

#### Removals that still prompt with the mounted drive prompt off

In Manual mode with an allow rule for `rm`, an `rm` on a mounted drive path can still prompt, without the `Dangerous rm operation on mounted drive path` reason:

* **Target outside your working directories**: `rm -rf /Volumes/USB/other` while you work in `/Volumes/USB/project` gets a prompt. To stop that prompt, [add a directory that contains the target](/docs/en/permissions#working-directories) to the session
* **Target with a `*`**: `rm -rf build/*` gets a prompt. Approve that prompt to run the command, or ask Claude to name each target without a `*`
* **Target that is a critical path**: `/mnt` itself and your working directory itself stay [critical paths](#which-paths-are-critical), so `rm -rf` on either gets a prompt. Approve that prompt to let the `rm` run
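
For a target outside your working directories, one way to launch the session is sketched here. It assumes you add the directory with the `--add-dir` flag and already have an allow rule for `rm` in your settings. The `claude_on_drive` function name is hypothetical.

```bash theme={null}
# Hypothetical wrapper: Manual mode, mounted drive prompt off, one extra directory.
# Assumes an allow rule for rm already exists in your settings.
# $1 = directory that contains the target
claude_on_drive() {
  CLAUDE_CODE_DISABLE_MOUNTED_DRIVE_RM_PROMPT=1 \
    claude --permission-mode default --add-dir "$1"
}
```

Running `claude_on_drive /Volumes/USB` from `/Volumes/USB/project` puts `/Volumes/USB/other` inside a working directory. The other two cases still prompt.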

### Critical-path removals in each permission mode

In certain `auto` mode sessions, the [classifier](#eliminate-prompts-with-auto-mode) can approve or block some [critical-path](#other-targets-that-count-as-critical-paths) `rm` commands whose target Claude Code can't check in advance, such as `rm -rf "$DIR"/*`.

For a critical-path removal the classifier doesn't decide, the default outcome depends on your permission mode:

| Mode | Outcome |
| :- | :- |
| `default`, `acceptEdits` | Asks you to approve it |
| `plan` | Asks you to approve it. When [the classifier reviews commands during planning](#analyze-before-you-edit-with-plan-mode) and no bypass permissions are available, handles it as in `auto` mode |
| `auto` | Asks you to approve it in the terminal, with a [time limit](#time-limits-and-denials-in-auto-and-bypasspermissions-modes). Denies it when that permission prompt isn't available, such as outside the terminal, or for an [in-process teammate](/docs/en/agent-teams#choose-a-display-mode) or a subagent started in the background |
| `dontAsk` | Denies it |
| `bypassPermissions` | In the terminal, asks you to approve it. See [the time limit and what happens elsewhere](#time-limits-and-denials-in-auto-and-bypasspermissions-modes) |

In some permission modes, an [ask rule](/docs/en/permissions#manage-permissions) or a [`PermissionRequest` hook](/docs/en/hooks#permissionrequest) can change these defaults.

### Time limits and denials in auto and bypassPermissions modes

In `auto` and `bypassPermissions` modes, the terminal's permission prompt for a [critical-path](#which-paths-are-critical) removal can show a two-minute countdown:

* If the countdown runs out before you answer, Claude Code denies the command and tells Claude what to do instead, so an unattended session keeps working.
* Press any key while the prompt is open to stop the countdown and keep the prompt waiting for your answer.
* After three of these prompts run out unanswered in a session, Claude Code stops showing them and immediately denies the removals it would have prompted for. Sending a new message starts the count over.
* In `bypassPermissions` mode, a permission prompt from an [in-process teammate](/docs/en/agent-teams#choose-a-display-mode) or a [subagent started in the background](/docs/en/sub-agents#which-subagents-run-in-the-background) has no countdown. For the `auto` mode denial in these cases, see [Critical-path removals in each permission mode](#critical-path-removals-in-each-permission-mode).

The time limit and the `auto` mode denial outside the terminal both apply in Claude Code v2.1.281 and later.

Outside the terminal, that prompt doesn't appear by default:

| Where | Default in `auto`, unless the [classifier decides](#critical-path-removals-in-each-permission-mode) | Default in `bypassPermissions` |
| :- | :- | :- |
| [VS Code extension](/docs/en/vs-code)'s chat panel | Denies it | Denies it unless a [`PermissionRequest` hook](/docs/en/hooks#permissionrequest) allows it |
| [Desktop app](/docs/en/desktop) | Denies it | Denies it unless a `PermissionRequest` hook allows it |
| [`-p` run](/docs/en/headless) or [Agent SDK session](/docs/en/agent-sdk/permissions) | Denies it | Your [`--permission-prompt-tool`](/docs/en/cli-reference#cli-flags) or [`canUseTool` callback](/docs/en/agent-sdk/user-input#handle-tool-approval-requests) decides. With neither, or under [`--permission-prompts none`](/docs/en/headless#turn-off-permission-prompts-in-unattended-runs), denies it unless a `PermissionRequest` hook allows it. To run these removals with no prompt instead, see [Turn off the critical-path removal prompt](#turn-off-the-critical-path-removal-prompt-in-bypasspermissions-mode) |

Wherever the removal is denied, you can read the whole command and run it in your shell.

To change these defaults, set [`CLAUDE_CODE_DISABLE_DANGEROUS_RM_TIMEOUT`](/docs/en/env-vars#variables) to `1`:

* **`bypassPermissions`**: the terminal prompt has no time limit, and the VS Code chat panel asks you
* **`auto`**: the [classifier](#eliminate-prompts-with-auto-mode) decides in the terminal, the VS Code chat panel, `-p` runs, and Agent SDK sessions

Set it in the environment that starts Claude Code, such as your shell or the SDK's `env` option, not in a Claude Code settings file.
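
In a POSIX shell, you can set the variable on the command line so it reaches that one launch instead of every later session. This is a minimal sketch, and the `claude_no_timeout` function name is hypothetical.

```bash theme={null}
# Hypothetical wrapper: set the variable for this launch and pass arguments through.
claude_no_timeout() {
  CLAUDE_CODE_DISABLE_DANGEROUS_RM_TIMEOUT=1 claude "$@"
}
```

For example, `claude_no_timeout --permission-mode bypassPermissions` starts a terminal session whose critical-path prompt waits for your answer.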

For the chat panel, add the variable to [`claudeCode.environmentVariables`](/docs/en/vs-code-settings#extension-settings) in VS Code's own user `settings.json`, then start a new conversation:

```json theme={null}
{
  "claudeCode.environmentVariables": [
    { "name": "CLAUDE_CODE_DISABLE_DANGEROUS_RM_TIMEOUT", "value": "1" }
  ]
}
```

### Turn off the critical-path removal prompt in bypassPermissions mode

To run Bash `rm` and `rmdir` commands that target [critical paths](#critical-paths) with no prompt in `bypassPermissions` mode, start Claude Code with [`CLAUDE_CODE_EVEN_MORE_DANGEROUSLY_SKIP_PERMISSIONS=1`](/docs/en/env-vars#variables) in its environment. This requires Claude Code v2.1.311 or later. Claude Code reads the variable from the launch environment only and [ignores it in a settings file's `env` block](/docs/en/settings-reference#variables-claude-code-ignores-in-env). For example, set it in [your shell](/docs/en/env-vars#set-variables-in-your-shell) and start `claude` from there:

> [tab] macOS, Linux, WSL
>
> ```bash theme={null}
> export CLAUDE_CODE_EVEN_MORE_DANGEROUSLY_SKIP_PERMISSIONS=1
> claude --permission-mode bypassPermissions
> ```

> [tab] Windows PowerShell
>
> ```powershell theme={null}
> $env:CLAUDE_CODE_EVEN_MORE_DANGEROUSLY_SKIP_PERMISSIONS = "1"
> claude --permission-mode bypassPermissions
> ```

> [tab] Windows CMD
>
> ```batch theme={null}
> set CLAUDE_CODE_EVEN_MORE_DANGEROUSLY_SKIP_PERMISSIONS=1
> claude --permission-mode bypassPermissions
> ```

> [!WARNING]
>
> With this variable set, you lose a safety prompt for destructive deletes: a command such as `rm -rf ~` can run without asking you. Set it only in an [isolated environment](#skip-all-checks-with-bypasspermissions-mode) whose contents you can afford to lose.

The variable takes effect only in `bypassPermissions` mode itself, not in plan mode, and only for commands the critical-path check flags in the Bash and [Monitor](/docs/en/tools-reference#monitor-tool) tools. That includes commands Claude Code can't fully parse, so those also run with no prompt.

#### Startup notices about the critical-path removal prompt

To check whether `CLAUDE_CODE_EVEN_MORE_DANGEROUSLY_SKIP_PERMISSIONS` is working, read the line Claude Code prints at startup. In a `-p` run, it's on stderr. In an Agent SDK app, pass the [`stderr` option](/docs/en/agent-sdk/typescript#options) to read it. The line says one of these:

* **`is set, so dangerous rm commands can run without a prompt`**: removals can run with no prompt once managed settings and plugin hooks have loaded. If removals keep getting a prompt or denial, see [Why the critical-path removal prompt stays on](#why-the-critical-path-removal-prompt-stays-on)
* **`has no effect in this session`** or **`has no effect on dangerous rm commands in this session`**: removals keep their usual prompt or denial for the whole session. To change that, find your case under [Why the critical-path removal prompt stays on](#why-the-critical-path-removal-prompt-stays-on)
* **`has no effect while the Windows registry cannot be read for managed settings`**: removals keep their usual prompt or denial, and the variable takes effect with no restart if a later read of the registry succeeds. If removals keep getting a prompt or denial, see [Why the critical-path removal prompt stays on](#why-the-critical-path-removal-prompt-stays-on)
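
In a scripted `-p` run, you can save stderr and match it against those phrases. This sketch assumes the phrases appear as quoted in the list. The `rm_notice` helper, its status words, and `stderr.log` are hypothetical.

```bash theme={null}
# Hypothetical helper: read saved stderr on stdin and summarize the notice.
# Assumes the notice contains the documented phrases verbatim.
rm_notice() {
  text=$(cat)
  case $text in
    *"is set, so dangerous rm commands can run without a prompt"*) echo "prompt-off" ;;
    *"has no effect while the Windows registry cannot be read"*) echo "registry-unread" ;;
    *"has no effect in this session"* | *"has no effect on dangerous rm commands"*) echo "prompt-on" ;;
    *) echo "no-notice" ;;   # a missing line says nothing either way
  esac
}

echo "has no effect in this session" | rm_notice   # prompt-on
```

To use it, redirect the run's stderr with `2> stderr.log`, then run `rm_notice < stderr.log`.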

A missing line doesn't mean the prompt is on: an Agent SDK app with no `stderr` option sees no line, and removals can still run with no prompt. If the line is missing anywhere else, check that you set the variable in the launch environment, that the session [can enter `bypassPermissions` mode](#skip-all-checks-with-bypasspermissions-mode), and that `claude` isn't running inside another session. Some sessions [start without the variable](#why-the-critical-path-removal-prompt-stays-on).

If you see one of these lines and didn't set the variable, find where it's set, such as your shell profile, and remove it.
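
A quick way to start that search is to scan common shell startup files. This sketch assumes bash or zsh, and the file list isn't complete: the variable could also come from a container image, a CI job, or a parent process. The `find_skip_var` helper is hypothetical.

```bash theme={null}
# Hypothetical helper: print each common startup file that mentions the variable.
# $1 = home directory; the file list is an assumption for bash and zsh
find_skip_var() {
  var=CLAUDE_CODE_EVEN_MORE_DANGEROUSLY_SKIP_PERMISSIONS
  for name in .profile .bash_profile .bashrc .zshenv .zprofile .zshrc; do
    if [ -f "$1/$name" ] && grep -q "$var" "$1/$name"; then
      printf '%s\n' "$1/$name"
    fi
  done
}

find_skip_var "$HOME"
```

After you edit the file, open a new shell or `unset` the variable in the current one before you start `claude`.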

#### Why the critical-path removal prompt stays on

If `CLAUDE_CODE_EVEN_MORE_DANGEROUSLY_SKIP_PERMISSIONS` has no effect and removals keep their [usual prompt or denial](#critical-path-removals-in-each-permission-mode), check for causes such as these:

* **Something else handles permission prompts**: a [`--permission-prompt-tool`](/docs/en/cli-reference#cli-flags) or an Agent SDK [`canUseTool` callback](/docs/en/agent-sdk/user-input) without [`--permission-prompts none`](/docs/en/headless#turn-off-permission-prompts-in-unattended-runs), a [`PermissionRequest` hook](/docs/en/hooks#permissionrequest) with any matcher, or a [mod](/docs/en/plugins/mods/events#hook-the-settings-hook-events) that handles that event. Remove the hook, mod, tool, or callback and restart `claude`
* **The [VS Code extension](/docs/en/vs-code)'s chat panel or the [Desktop app](/docs/en/desktop) runs the session**: start `claude` in a terminal instead, such as an IDE's integrated terminal
* **A rule covers Bash, Edit, or Read**: a [deny or ask rule](/docs/en/permissions#manage-permissions) that targets one of these tools, at launch or once Claude Code reads it during the session, even if you remove it later. Remove the rule and restart `claude`. To leave a tool out, use [`--tools`](/docs/en/cli-reference#cli-flags) instead of a deny rule
* **[`permissions.blockReadsOutsideWorkingDirectories`](/docs/en/settings-reference#permissions-blockreadsoutsideworkingdirectories) is on**: remove the setting from every settings file that sets it to `true`, then restart `claude`
* **`claude` runs inside another session**: a `claude` started from a session's Bash tool or a hook, even with the variable on its command line. Start `claude` from your own shell. Don't rely on this nested-session limit as a security boundary
* **A `PreToolUse` hook answers `ask` for a removal**: change what the hook returns
* **Claude Code starts the session for you**: [background sessions](/docs/en/agent-view), [agent team](/docs/en/agent-teams) teammates in split panes, and sessions a [Remote Control](/docs/en/remote-control) server creates start without the variable. Start `claude` from your own shell
* **Managed settings can't be read**: Claude Code hasn't successfully read your [managed settings](/docs/en/managed-settings) sources. If server-managed settings keep failing to load, see [Remote managed settings failed to load](/docs/en/errors#remote-managed-settings-failed-to-load). For any other failure that isn't a registry query, ask whoever manages that source to fix it
* **The Windows registry can't be queried**: on Windows and in WSL, the variable needs an answer from the registry, even when [WSL doesn't use it for settings](/docs/en/settings-reference#wslinheritswindowssettings). The query can fail for the whole session in a container on a WSL2 kernel, or in WSL when Windows isn't in English or interop is off. If interop is off, turn it on. Otherwise, run those removals yourself

### Remove-Item in PowerShell

When you enable the [PowerShell tool](/docs/en/tools-reference#powershell-tool), Claude Code gives `Remove-Item` and the `cmd` built-ins `rd`, `rmdir`, `del`, and `erase` their own checks, separate from the `rm` critical-path list. For `Remove-Item`, the outcome depends on the target, and the first matching case applies:

* **System paths**: the filesystem root and its top-level directories, drive roots and their top-level directories, and your home directory. Claude Code denies the command in every mode, without asking you.
* **Wildcards**: a bare `*`, or any target ending in `/*` or `\*`, including a glob under a shell variable such as `$dir/*`. Claude Code denies the command in every mode, without asking you, before the [classifier](#eliminate-prompts-with-auto-mode) sees it.
* **Your working directory or one of its parents, with `-Recurse`**: Claude Code treats the command like any other that needs approval in your permission mode, so it asks you in modes that ask, sends it to the classifier in `auto` mode, and denies it in `dontAsk` mode. `bypassPermissions` mode skips this check.

The system-paths case also applies to `rd`, `rmdir`, `del`, and `erase` when Claude runs them through `cmd`, as in `cmd /c rd /s /q C:\Users`. By default, Claude Code denies such a command in every mode, without asking you. This `cmd` check requires Claude Code v2.1.283 or later.

When judging a `cmd` target, Claude Code treats a PowerShell variable that follows literal text as empty. That makes `cmd /c rd /s /q "C:\$name"` a removal of `C:\`, so it is denied too. A trailing wildcard counts as the folder it empties, so `cmd /c del /q C:\*` is denied and `cmd /c del /q dist\*` in your project is not.

To turn the `cmd` check off, set [`CLAUDE_CODE_DISABLE_POWERSHELL_CMD_RM_DENY=1`](/docs/en/env-vars#variables) in the environment that launches Claude Code. Claude Code ignores this variable in a settings file's `env` block. `Remove-Item` on a system path stays denied either way.

## See also

* [Permissions](/docs/en/permissions): allow, ask, and deny rules; managed policies
* [Configure auto mode](/docs/en/auto-mode-config): tell the classifier which infrastructure your organization trusts
* [Hooks](/docs/en/hooks): custom permission logic via `PreToolUse` and `PermissionRequest` hooks
* [Security](/docs/en/security): safeguards and best practices
* [Sandboxing](/docs/en/sandboxing): filesystem and network isolation for Bash commands
* [Non-interactive mode](/docs/en/headless): run Claude Code with the `-p` flag