# Test plugins with evals
Source: https://code.claude.com/docs/en/plugin-evals

Write eval cases for your Claude Code plugin, run them with `claude plugin eval`, grade the results, compare against a no-plugin baseline, and gate CI on the score.

The `claude plugin eval` shell command runs your [plugin](/docs/en/plugins/overview) against a suite of test cases and scores the results. Each case is a realistic prompt plus one or more graders. A grader is a pass/fail check on what Claude produced, such as a regex over the reply, whether a particular tool was called, or a rubric that a second model judges the reply against.

You don't have to write the suite manually. `claude plugin eval init` asks you about your plugin, proposes the cases and graders, tries them, and writes the files. You can also ask Claude to do the same from a session you already have open.

Use evals to:

* Measure how reliably your plugin leads Claude to produce the right outcome
* Catch regressions when you change the plugin or a new model is released
* See what the plugin contributes compared with no plugin

This page is for plugin and skill authors who have a working plugin and want to test its behavior, and for teams that gate plugin changes in CI. For iterating on one skill inside a Claude Code conversation, the [skill-creator plugin](/docs/en/skills#run-evals-with-skill-creator) runs a similar comparison with its own `evals/evals.json` format, and neither tool reads the other's case files. To create a plugin, see [Create a plugin](/docs/en/plugins/create); to check a plugin's files for syntax and schema errors rather than its behavior, use [`claude plugin validate`](/docs/en/plugins/cli-reference#plugin-validate).

> [!NOTE]
>
> Every eval run and every judge grader is a real model call on your account, counted against your plan's usage or your API bill, so check the [requirements](#requirements) first. Then [create your first eval suite](#create-your-first-eval-suite), or go to [Run evals in CI](#run-evals-in-ci) if you already have one.

## Requirements

To run plugin evals you need:

* Claude Code v2.1.269 or later. Run `claude --version` to check and `claude update` to upgrade.
* Git 2.31 or later, if git is installed. Run `git --version` to check. With an older git, `claude plugin eval` [stops before running any case](#git-is-too-old-for-claude-plugin-eval). Without git, it runs normally.
* A plugin directory with a `plugin.json` or `.claude-plugin/plugin.json` manifest, or a [skills-directory plugin](/docs/en/plugins/loading#plugins-shared-through-a-repository).
* The same authentication and model provider your normal Claude Code sessions use. Eval runs, judge-scored graders, and `claude plugin eval init` call the model with your credentials, so they count against your plan's usage limits or your API bill. When the command reports a cost, the figure is a [list-price estimate](/docs/en/costs) of those calls. If you run Claude Code on Amazon Bedrock, Google Cloud's Agent Platform, or Microsoft Foundry, run the suite from a shell that exports the same provider variables as your normal sessions, because each run inherits them from that shell as the [`env` field](#prompt-md-fields) describes.
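The two version requirements can be checked in one pass. This is a minimal sketch, assuming each tool's `--version` output contains a dotted version number and that your `sort` supports `-V`. The helper names `version_ge` and `check_tool` are hypothetical:

```bash theme={null}
# Hypothetical helper: succeeds when version $1 is at least version $2.
version_ge() {
  [ "$(printf '%s\n%s\n' "$2" "$1" | sort -V | head -n 1)" = "$2" ]
}

# Hypothetical helper: reports whether tool $1 meets minimum version $2.
# Assumption: the first dotted number in `--version` output is the version.
check_tool() {
  if ! command -v "$1" >/dev/null 2>&1; then
    echo "$1: not found"
    return 0
  fi
  found=$("$1" --version | grep -oE '[0-9]+(\.[0-9]+)+' | head -n 1)
  if version_ge "$found" "$2"; then
    echo "$1 $found: ok"
  else
    echo "$1 $found: needs $2 or later"
  fi
}

check_tool claude 2.1.269
check_tool git 2.31   # "not found" is fine: evals run normally without git
```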

## How an eval run works

An eval suite lives in a directory called `evals/` inside your plugin, laid out as [Write and refine cases](#write-and-refine-cases) shows. Each case is its own subdirectory with a [prompt](#set-run-limits-and-tools-in-prompt-md) and one or more [graders](#grade-the-result). The prompt is something a person using your plugin might type, such as a request one of its skills should handle.

### What happens in a run

For each run of a case, Claude Code starts a fresh, [isolated](#how-runs-are-isolated) [non-interactive session](/docs/en/headless) with your plugin loaded. It sends the prompt and lets Claude work until it finishes or hits the case's turn or time limit. Each grader then checks the final reply, the transcript, or a file Claude created, and returns a pass or a fail.

### How a case is scored

One run of a non-deterministic agent tells you little, so each case runs three times by default. A run's score is the fraction of its graders that passed, weighted if you set weights, and the case's score is the mean across its runs. A case passes when its score meets the [`--threshold`](#command-options), `1.0` by default.
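Written as a formula, the scoring might look like this. The symbols are illustrative, and the sketch assumes that weighting means a weighted fraction and that an unweighted grader counts as weight 1. Let $w_g$ be grader $g$'s weight, $p_{r,g}$ be 1 if it passed in run $r$ and 0 otherwise, $R$ be the number of runs, and $\tau$ be the threshold:

$$
s_r = \frac{\sum_g w_g \, p_{r,g}}{\sum_g w_g}, \qquad S = \frac{1}{R} \sum_{r=1}^{R} s_r, \qquad \text{the case passes when } S \ge \tau
$$

For example, take two graders with weights 2 and 1. If both pass in two runs and only the weight-2 grader passes in the third:

$$
S = \frac{1}{3}\left(1 + 1 + \frac{2}{3}\right) = \frac{8}{9} \approx 0.89
$$

That case fails at the default threshold of `1.0` and passes at `0.8`.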

To estimate model usage, count roughly cases × runs agent runs with the plugin and the same number again for the [no-plugin baseline](#the-no-plugin-baseline), plus three short judge calls per `llm` or `baseline` grader per run.
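That estimate is easy to work out before you start a suite. This is a rough sketch, assuming every case has the same number of judge-scored graders and that they run in every arm. The `count_calls` helper is hypothetical:

```bash theme={null}
# Hypothetical helper: count_calls <cases> <runs> <arms> <judged graders per case>
# Assumption: judged graders run in every arm, with three judge calls each.
count_calls() {
  agent_runs=$(( $1 * $2 * $3 ))
  judge_calls=$(( agent_runs * $4 * 3 ))
  echo "agent runs: $agent_runs, judge calls: $judge_calls"
}

count_calls 5 3 2 1   # agent runs: 30, judge calls: 90
count_calls 5 1 1 1   # agent runs: 5, judge calls: 15
```

An agent run can span several turns, so it usually costs more than a single judge call.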

### The no-plugin baseline

A high score on its own doesn't tell you the plugin helped, because Claude might do as well without it. To isolate the plugin's effect, Claude Code repeats a case's runs with the plugin unloaded, which produces two scores, `WITH` and `W/OUT`. Their difference, `Δ`, is what the plugin contributed. If a case scores 1.0 both with and without the plugin, the plugin isn't what made it pass.

The two sets of runs are called the with-arm and the without-arm; [Score against the no-plugin baseline](#compare-against-a-no-plugin-baseline) covers which cases run the with-arm only and how graders are scored across the two arms.

## Create your first eval suite

This walkthrough writes one case for your own plugin, runs it, and reads the result. Before you start, make sure you have:

* Claude Code v2.1.269 or later and the other [requirements](#requirements)
* A terminal open at your plugin's root directory, the one containing `plugin.json` or `.claude-plugin/plugin.json`
* One skill in the plugin you want to test, and a request a user would type that should trigger it

**1. Create the cases**

From the plugin root, run:

```bash theme={null}
claude plugin eval init
```

If Claude Code doesn't already trust this directory, it first asks `Trust this plugin directory?`; answer `y`.

An interactive Claude Code session then opens. Claude reads your plugin and asks you what a good result looks like. It proposes prompts that should and shouldn't trigger the plugin, designs graders for each, and runs them once as a trial to check that they behave. It then writes one case directory per prompt under `evals/`, each named after its prompt.

When Claude tells you the suite is ready, exit that session with `/exit` or Ctrl+D to return to your shell.

If you already have a Claude Code session open at the plugin root, you can instead ask Claude there to run `claude plugin eval init`. Claude runs the command and then asks you the same questions in that conversation.

If you'd rather write a case yourself to see exactly what the files contain, follow [Write a case manually](#write-a-case-manually) and come back here to run it.

**2. Run the suite**

Back at your shell in the plugin root, run every case under `evals/`:

```bash theme={null}
claude plugin eval .
```

You already trusted this directory during step 1, so the run starts immediately. If you wrote the case manually instead, the run first asks `Trust this plugin directory? [y/N]`; answer `y`. [What a run can access](#security) explains what you're agreeing to.

Each case runs three times with your plugin and three times without it, so one case is six runs. A progress line prints as each run finishes, with that run's score and each grader's verdict.

**3. Read the summary**

When the suite finishes, you see a summary table, followed by the report's location:

```text theme={null}
CASE        WITH  W/OUT Δ      RUNS COST    NOTES
first-case  1.00  0.33  +0.67  6    $0.61

1 case(s) · mean Δ +0.67 · 74s · $0.61
Report: /Users/you/my-plugin/evals/results/2026-09-10T17-02-11-482Z/report.html
Published: https://claude.ai/... · keep local next time with --no-publish
```

`WITH` is the case's score with your plugin loaded, `W/OUT` is the score without it, and a positive `Δ` means the plugin raised the score. `COST` is a list-price estimate of the model calls, and `NOTES` shows the highest-weight failing grader's explanation, or the run's error, from the with-arm.

**4. Open the report and iterate**

Open the `Published:` URL, or the `Report:` path when no `Published:` line appears. The report shows each grader's verdict and explanation for every run and, for `llm` graders, the judge's votes and the excerpt it judged. The `Published:` line appears only when your account can [publish reports](#html-report).

The most common first finding is a `Δ` near zero with the case's `tool_used: Skill` grader failing, which means Claude isn't choosing your skill on natural phrasing. Adjust the skill's [`description`](/docs/en/skills#frontmatter-reference), run `claude plugin eval .` again, and compare.

You can iterate on one case with fewer runs. A single run is noisy, so confirm any change at the default three runs before you trust it. With one arm, the table shows `SCORE` and `PASS%` columns instead of `WITH`, `W/OUT`, and `Δ`. This command runs a single arm once:

```bash theme={null}
claude plugin eval . --case <case-name> --runs 1 --ablation none
```

Replace `<case-name>` with one of the directory names under `evals/`.

## Write and refine cases

The cases `claude plugin eval init` writes are plain files you can open, change, and add to. A case is a directory under the plugin's eval directory that contains a `prompt.md`, a `case.yaml`, or both. Give each case at least one grader, as a `graders/<name>.md` file or a `graders:` entry in `case.yaml`, because a case without one fails to load. To group cases, nest them under a directory that isn't itself a case; anything inside a case directory, such as `graders/` and fixture files, belongs to that case.

This is the layout `claude plugin eval init` writes and the one to use for new suites. The [eval suite reference](#eval-suite-reference) has the complete tree, including mocks and results:

```text theme={null}
my-plugin/
├── .claude-plugin/plugin.json
├── skills/...
└── evals/
    ├── first-case/
    │   ├── prompt.md          # frontmatter: case fields; body: the prompt
    │   ├── graders/
    │   │   ├── criteria.md    # frontmatter: type + options; body: rubric or pattern
    │   │   └── skill-fired.md
    │   └── case.yaml          # optional: needed only for context.* fields
    ├── ignores-unrelated-request/
    │   └── ...
    └── results/               # written by each run; add to .gitignore
```
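Because a case without a grader fails to load, it can help to check the layout before you spend any model calls. This is a minimal sketch, assuming every `prompt.md` or `case.yaml` outside `results/` marks a case directory and that `graders:` is a top-level key in `case.yaml`. The `cases_without_graders` helper is hypothetical:

```bash theme={null}
# Hypothetical helper: prints each case directory under $1 that has no grader.
# Assumption: a fixture file named prompt.md or case.yaml also counts as a case here.
cases_without_graders() {
  find "$1" -path "$1/results" -prune -o \
    \( -name prompt.md -o -name case.yaml \) -print |
    sed 's#/[^/]*$##' | sort -u |
    while IFS= read -r dir; do
      # A grader is either a graders/<name>.md file or a graders: entry.
      ls "$dir"/graders/*.md >/dev/null 2>&1 && continue
      grep -qs '^graders:' "$dir/case.yaml" && continue
      echo "$dir"
    done
}
```

Run `cases_without_graders evals` from the plugin root. No output means every case it found has at least one grader.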

### Write a case manually

Having Claude write the cases with `claude plugin eval init` is the recommended path. To write one yourself instead, start from a blank template. The following command writes a case named `first-case` with a placeholder `prompt.md` and one placeholder grader, and runs nothing:

```bash theme={null}
claude plugin eval init --bare first-case
```

```text theme={null}
evals/first-case/
├── prompt.md            # the prompt sent to Claude, plus run limits
└── graders/
    └── criteria.md      # one grader: how to score the result
```

In `prompt.md` you write the message Claude receives in each run, and set the run's limits and the tools the case may use in its frontmatter. Open `evals/first-case/prompt.md` and replace the placeholder body with a request one of your skills should handle, phrased the way a user would type it rather than naming the skill. This example is for a skill that drafts commit messages; use your own request:

```markdown theme={null}
---
max_turns: 10
allowed_tools: [Read, Glob, Grep, Skill]
---

Write me a commit message for this change: I renamed getUser to fetchUser and updated the three call sites.
```

Each run starts in an empty working directory, so put whatever the task needs in the prompt itself, or [set up the workspace](#add-setup-or-history-with-case-yaml) first.

The [full list of frontmatter fields](#prompt-md-fields) covers the model, timeout, tags, and environment variables.

Each file under `graders/` is one check applied after the run. Open `evals/first-case/graders/criteria.md` and replace the placeholder with a rubric for the judge model, written as concrete PASS and FAIL conditions:

```markdown theme={null}
---
type: llm
---

PASS if <what a correct response contains>.
FAIL if <what a wrong or missing response looks like>.
```

Then add a second grader that checks whether your skill is what produced the answer. Create `evals/first-case/graders/skill-fired.md`, replacing `your-skill-name` with the skill's directory name under `skills/`, which is the name Claude invokes it by:

```markdown theme={null}
---
type: tool_used
tool: Skill
input_match: '"skill"\s*:\s*"(?:[\w-]+:)?your-skill-name"'
---
```

This passes when Claude invoked that skill at least once during the run, including by its namespaced `plugin-name:skill-name` form.
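You can try the pattern's logic locally before running the case. This sketch translates it to a POSIX extended regex for `grep -E`, which isn't the engine the grader uses, and assumes the tool input is matched as JSON text. The skill name `commit-writer` and the `matches_skill` helper are hypothetical:

```bash theme={null}
# POSIX ERE translation of the input_match pattern (hypothetical skill name).
pattern='"skill"[[:space:]]*:[[:space:]]*"([[:alnum:]_-]+:)?commit-writer"'

# Hypothetical helper. Assumption: the tool input is matched as JSON text.
matches_skill() {
  if printf '%s\n' "$1" | grep -Eq "$pattern"; then echo match; else echo "no match"; fi
}

matches_skill '{"skill": "commit-writer"}'             # match
matches_skill '{"skill":"my-plugin:commit-writer"}'    # match
matches_skill '{"skill": "commit-writer-v2"}'          # no match
```

The closing quote in the pattern is what keeps a longer skill name with the same prefix from matching.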

[Grader types](#grader-types) lists the other checks available, such as matching a regex or confirming a file was created.

With the prompt and both graders saved, run the case the way the [quickstart](#create-your-first-eval-suite) does, with `claude plugin eval .` from the plugin root.

### Set run limits and tools in prompt.md

Set a case's `max_turns`, `timeout_seconds`, `model`, `tags`, and `allowed_tools` in `prompt.md` frontmatter. For the other fields and the defaults, see the [prompt.md frontmatter](#prompt-md-fields) reference.

Claude receives the body exactly as you wrote it. `@path` mentions in it aren't expanded into file attachments, so if Claude needs to read a file, list a tool such as `Read` in `allowed_tools`.
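A prompt that sets all five fields and asks Claude to read a file might look like this sketch. The case name `release-notes`, the file `CHANGES.txt`, and the field values are hypothetical choices rather than defaults:

```bash theme={null}
# Hypothetical case name, file name, and values.
mkdir -p evals/release-notes
cat > evals/release-notes/prompt.md <<'EOF'
---
max_turns: 8
timeout_seconds: 180
model: claude-sonnet-5
tags: [smoke]
allowed_tools: [Read, Skill]
---

Read CHANGES.txt and draft release notes for the next version.
EOF
```

The body names the file in plain words and lists `Read`, so Claude opens it with a tool call. The workspace starts empty, so the file has to be put there by a scaffold script, and the case still needs a grader before it loads.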

### Choose and weight graders

A grader's frontmatter sets its `type`, and optionally a `weight` that makes it count for more of the run's score and an [`arm`](#compare-against-a-no-plugin-baseline) that controls how it's scored against the baseline. Of the six types, `regex`, `tool_used`, `tool_order`, and `file_exists` are computed from the transcript and files and cost nothing, while `llm` and `baseline` call a judge model and add to the run's cost.

There are no custom-code graders.

[Grader types](#grader-types) lists each type's options and pass condition, and [what a grader can look at](#what-a-grader-can-look-at) lists the values `target` and `focus` accept.
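To make one check count for more of the score, add `weight` to its frontmatter. This is a minimal sketch, assuming `weight` takes a plain number and defaults to 1. The grader name `commit-format` and the rubric are hypothetical:

```bash theme={null}
# Hypothetical grader. Assumption: weight is a number and defaults to 1.
mkdir -p evals/first-case/graders
cat > evals/first-case/graders/commit-format.md <<'EOF'
---
type: llm
weight: 2
---

PASS if the reply contains a commit message that mentions renaming getUser to fetchUser.
FAIL if the reply has no commit message or describes a different change.
EOF
```

Under those assumptions, next to one unweighted scored grader this check decides two thirds of the run's score.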

By default, the judge for `llm` and `baseline` graders is the model Claude Code uses for background tasks. Pass `--judge-model sonnet` or a full model ID to choose the judge yourself.

#### Choose graders that give a stable signal

An `llm` grader asks a model for a verdict, so its answer can differ between runs, and it differs more the longer the text it has to read. These habits keep a suite's scores steady enough to trust:

* For long output such as a generated file, grade it with a `regex` grader over the file's contents, which checks the whole file the same way every time. Keep `llm` graders for short outputs, with rubrics written as concrete PASS and FAIL conditions.
* Give each case one grader on the result, such as the final message or a produced file, and one on the steps Claude took to produce it, such as `tool_used` or `tool_order`. Together they tell you both whether the answer was right and whether your plugin produced it.
* If a case's `tool_used: Skill` grader passes but `Δ` is negative, suspect the judge before the plugin. A small judge model can mark a correct answer wrong because it's formatted differently from what the rubric describes. Re-run with `--judge-model sonnet`, and tighten the rubric so formatting doesn't decide the verdict.
* To check that a build or test passed inside the run, have the prompt ask Claude to run it and write the outcome to a file, grade that file, and assert the command ran with a `tool_used` grader whose `input_match` names the command.
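The build-or-test habit can be sketched as a prompt plus a `tool_used` grader. The case name `tests-pass` and the file `test-result.txt` are hypothetical, and the sketch assumes `input_match` is applied to the `Bash` call's input the same way it is for `Skill`:

```bash theme={null}
# Hypothetical case and file names.
mkdir -p evals/tests-pass/graders
cat > evals/tests-pass/prompt.md <<'EOF'
---
max_turns: 10
allowed_tools: [Read, Write, Bash, Skill]
---

Run npm test, then write PASSED or FAILED to test-result.txt.
EOF

# Assumption: input_match is tested against the Bash call's input.
cat > evals/tests-pass/graders/ran-tests.md <<'EOF'
---
type: tool_used
tool: Bash
input_match: 'npm test'
---
EOF
```

Add a second grader over `test-result.txt` for the outcome itself, and run the suite with `--allow-tools Write "Bash(npm test *)"` so both tools are granted.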

### Score against the no-plugin baseline

When a plugin is under test, a case normally runs in two arms. The with-arm is its runs with the plugin loaded, and the without-arm is the same number of runs without it. The summary and report show both scores and `Δ`, the with-arm score minus the without-arm score.

In these situations a case runs the with-arm only, so it gets no `W/OUT` score or `Δ`:

* **You pass `--ablation none`**: every case runs one arm, which halves the cost when you don't need the comparison, such as while iterating on graders.
* **The case resumes a transcript and the target is a path**: with a [target](#choose-what-to-evaluate) such as `.` rather than an installed plugin's name, a [`context.history_file`](#add-setup-or-history-with-case-yaml) case runs one arm by default, on the assumption that the recorded conversation already reflects the plugin. The run prints a `single-arm (no Δ)` notice on stderr naming these cases. To compare the resumed turn with and without the plugin, pass `--ablation with-without`.
* **No plugin was found for the case**: when the target is a path, a case whose plugin Claude Code couldn't locate also runs one arm by default. See [the baseline arm shows no plugin](#the-baseline-arm-shows-no-plugin-or-delta-is-zero) to fix it.
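Setting `--ablation` explicitly avoids depending on the per-case default. One way to switch between the two modes is sketched here; the `eval_case` helper and its mode names are hypothetical:

```bash theme={null}
# Hypothetical helper: eval_case <case-name> <iterate|compare>
eval_case() {
  case "$2" in
    # One arm, one run: cheapest, no W/OUT score or delta.
    iterate) claude plugin eval . --case "$1" --runs 1 --ablation none ;;
    # Both arms, including for a case that resumes a transcript.
    compare) claude plugin eval . --case "$1" --ablation with-without ;;
    *) echo "usage: eval_case <case-name> <iterate|compare>" >&2; return 2 ;;
  esac
}
```

For example, `eval_case resume-review compare` scores a hypothetical `context.history_file` case in both arms.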

In a two-arm run, some graders are reported with `scored: false`. A check like "the skill was invoked" can never pass without the plugin, so counting it would push the without-arm toward zero and inflate `Δ`. To keep the two arms comparable, Claude Code excludes such graders from the score in both arms and reports them in the with-arm as pass/fail indicators only. That includes:

* Every `tool_used` grader whose `tool` is `Skill`
* Every `regex` grader with `target: mock_calls` and every `llm` grader with `focus: mock_calls`, when each [mocked server](#mock-mcp-servers) in the case is one your plugin declares
* Any grader you mark `arm: with-only`
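A small worked example shows the inflation. Assume a hypothetical case with two equally weighted graders: a result check that passes in every run of both arms, and a `tool_used: Skill` check that passes only in the with-arm:

$$
\Delta_{\text{counted}} = \frac{2}{2} - \frac{1}{2} = 0.5, \qquad \Delta_{\text{excluded}} = \frac{1}{1} - \frac{1}{1} = 0
$$

Counting the skill check would credit the plugin with `+0.50` even though Claude gave an equally correct answer without it.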

Three settings change that exclusion:

* **Every grader excluded**: if every grader in a case is in the excluded set, they're scored normally instead, since there would be nothing left to score.
* **`arm: both`**: set `arm: both` on a grader to score it in both arms, which is what you want for a "must not invoke the skill" check with `min: 0` and `max: 0`.
* **`--ablation none`**: under `--ablation none` nothing is excluded, so the same suite can produce a different absolute score in the two modes.
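A "must not invoke the skill" grader might look like this sketch. It reuses the `ignores-unrelated-request` case from the suite layout; the file name `skill-silent.md` is hypothetical, and it assumes `min` and `max` bound the number of matching calls:

```bash theme={null}
# Hypothetical grader file. Assumption: min and max bound the matching call count.
mkdir -p evals/ignores-unrelated-request/graders
cat > evals/ignores-unrelated-request/graders/skill-silent.md <<'EOF'
---
type: tool_used
tool: Skill
input_match: '"skill"\s*:\s*"(?:[\w-]+:)?your-skill-name"'
min: 0
max: 0
arm: both
---
EOF
```

The without-arm passes this check trivially, so a negative `Δ` from it points to a skill that triggers on unrelated requests.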

### Use a different eval directory

If `evals/` is already taken by another tool, keep the suite in a different directory. You can record that directory in the plugin's `plugin.json` so every run and every collaborator uses it, or pass it on the command line for a single run:

* **In `plugin.json`**: add `"experimental": { "evals": "quality/evals" }`.
* **On the command line**: pass `--eval-dir quality/evals` to both `claude plugin eval` and `claude plugin eval init`.

If you set both, the flag's directory is used. Give a relative path of plain directory names such as `qa` or `quality/evals`. An absolute path or one containing `..` isn't accepted: as a flag value it's an error, while an unusable manifest value prints a `Warning:` line and the run uses `evals/` instead. Cases, results, and `init` output all move to that directory.
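This sketch shows where the setting sits in a manifest. It writes a throwaway plugin with the hypothetical name `demo-plugin` and assumes a manifest with only `name` and this setting is enough for illustration; in a real plugin, add the key to your existing file instead:

```bash theme={null}
# Hypothetical throwaway plugin, so no real manifest is overwritten.
mkdir -p demo-plugin/.claude-plugin demo-plugin/quality/evals
cat > demo-plugin/.claude-plugin/plugin.json <<'EOF'
{
  "name": "demo-plugin",
  "experimental": { "evals": "quality/evals" }
}
EOF
```

With that manifest, `claude plugin eval .` from `demo-plugin/` reads cases from `quality/evals/`, and adding `--eval-dir qa` overrides it for one run.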

## Set up fixtures and mocks

A case can need more than a prompt: files or a git repository in the workspace, an earlier conversation to continue, or answers from the MCP servers your plugin connects to. Each of those is set up beside the case so runs stay repeatable.

### Seed the workspace or conversation

Each run starts in an empty workspace. When a case needs more than the prompt, add a `case.yaml` beside `prompt.md` with a `context` block:

* **Fixture files or a git repository**: write a Bash script in the case directory and name it in `context.scaffold_script`. The script runs as you, outside the agent's sandbox, and only when you pass `--scaffold`, so pass that flag only for suites you or your organization wrote.
* **An earlier conversation to continue**: save the transcript as a `.jsonl` file and name it in `context.history_file`, and the case's prompt becomes the next user turn. When the target is a path, such a case runs [without a baseline arm](#compare-against-a-no-plugin-baseline) by default.
* **Fixture directories Claude can read during the run**: list them in `context.add_dirs`.

A `case.yaml` also needs `schema_version: "1.1"` and `name`; the [case.yaml fields](#case-yaml-fields) reference has the full list.

This `case.yaml` seeds a workspace from a script and lets Claude read fixtures from a `resources/` directory:

```yaml theme={null}
schema_version: "1.1"
name: changelog-from-diff
tags: [smoke]
context:
  scaffold_script: fixture.sh
  add_dirs: [resources]
```

A scaffold script starts in the empty workspace with a small fixed environment: your shell's `PATH`, `HOME` set to the run's temporary home directory, `TMPDIR`, and a few constants such as `TERM=dumb`. Nothing else from your shell reaches it, and neither do the case's `EVAL_*` variables. If the script exits non-zero or runs longer than 120 seconds, that run scores 0 with a `scaffold failed` error. Use the script for files and git state only, since project configuration it writes [isn't loaded](#how-runs-are-isolated).
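A `fixture.sh` for the `changelog-from-diff` case might look like this sketch. The file contents, commit messages, git identity, and `change.diff` are hypothetical. It sets the identity inside the repository because `HOME` is a temporary directory, so your global git configuration isn't there:

```bash theme={null}
# Writes a hypothetical scaffold script into the case directory.
mkdir -p evals/changelog-from-diff
cat > evals/changelog-from-diff/fixture.sh <<'EOF'
#!/usr/bin/env bash
set -euo pipefail   # any failure exits non-zero, which fails the scaffold

git init -q -b main
git config user.name "Eval Fixture"          # placeholder identity
git config user.email "fixture@example.com"

echo 'export function getUser() {}' > api.js
git add api.js
git commit -q -m "Add getUser"

echo 'export function fetchUser() {}' > api.js
git commit -q -am "Rename getUser to fetchUser"

# Save the diff so Claude can open it with Read.
git diff HEAD~1 HEAD > change.diff
EOF
chmod +x evals/changelog-from-diff/fixture.sh
```

Saving the diff as a file means the case needs no `Bash` grant to see it. Run the suite with `--scaffold`, or the script is skipped.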

### Mock MCP servers

You can evaluate a plugin whose skills call MCP tools without the real service behind them. Put one Markdown file per tool under `evals/mocks/<server>/<tool>.md` for the whole suite, or under a case's own `mocks/` directory for one case, where `<server>` is the server's name in your plugin's [MCP configuration](/docs/en/plugins/components#mcp-servers).

By default, Claude Code registers substitute servers under your plugin's server names. On a substitute, tools with a mock file answer from it and are allowed without an `--allow-tools` grant, and a tool with no mock file isn't available to Claude. A substitute with no mocks appears in the case's `mocked:` progress line as `plugin_<plugin>_<server>[not started: no mock]`. Substitutes don't sandbox the plugin, which [runs as you](#security).

The file's body is what the tool returns to Claude. This mock substitutes for a `create_issue` tool on a server named `tracker`, checks the input Claude sends, and echoes the title back. Save it as `evals/mocks/tracker/create_issue.md`:

```markdown theme={null}
---
expect:
  title: string
  priority: [low, medium, high]
---

Created issue #4821: {{input.title}}
```

A mock file's body and frontmatter accept these options:

* **Substitutions**: insert fields from the call's input with `{{input.<field>}}`, and the contents of a fixture file beside the mock with `{{file:fixtures/{input.<field>}.json}}`.
* **`expect:`**: the `expect:` block guards the input. If a call violates it, the run aborts with score 0 and records why, so a case can assert what your plugin asked the server to do.
* **`error: true`**: set `error: true` to return the body as a tool error instead.
* **`type: agent`**: set `type: agent` to have the judge model answer as the server from instructions in the body. Calls to agent mocks share one [budget per run](#mock-call-budget-exceeded) of four times the case's `max_turns`, and a call past it aborts the run with score 0.
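This sketch combines two of those options: a suite-wide mock that answers from a fixture file, and a case-level mock that returns an error. The `get_issue` tool, its `id` field, the fixture contents, and the `tracker-down` case are hypothetical, and it assumes a case's `mocks/` directory uses the same `<server>/<tool>.md` layout:

```bash theme={null}
# Hypothetical tool: a call with id "4821" returns fixtures/4821.json.
mkdir -p evals/mocks/tracker/fixtures
cat > evals/mocks/tracker/get_issue.md <<'EOF'
---
expect:
  id: string
---

{{file:fixtures/{input.id}.json}}
EOF
echo '{"id": "4821", "title": "Login fails", "priority": "high"}' \
  > evals/mocks/tracker/fixtures/4821.json

# Assumption: case-level mocks use the same <server>/<tool>.md layout.
mkdir -p evals/tracker-down/mocks/tracker
cat > evals/tracker-down/mocks/tracker/create_issue.md <<'EOF'
---
error: true
---

The tracker is unavailable. Try again later.
EOF
```

The error mock lets one case test how your skill handles a failed call while the rest of the suite sees a working server.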

The [mock file reference](#mock-files) lists every key and the `_server.md` and `_tools.json` files.

To grade the calls themselves, set `target: mock_calls` on a `regex` grader or `focus: mock_calls` on an `llm` grader.
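A minimal sketch of a `regex` grader over the mock calls follows. The pattern goes in the file's body, as the suite layout's comment describes, and it matches the answer of the `create_issue` mock above, since `mock_calls` shows each call with its input and the mock's answer. The `file-a-bug` case and the grader file name are hypothetical:

```bash theme={null}
# Hypothetical case. The body holds the pattern, which matches
# the mock's answer in the mock calls.
mkdir -p evals/file-a-bug/graders
cat > evals/file-a-bug/graders/created-issue.md <<'EOF'
---
type: regex
target: mock_calls
---

Created issue #4821
EOF
```

When every mocked server in the case is one your plugin declares, a two-arm run reports this grader as an indicator rather than scoring it.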

To run against the plugin's real MCP servers instead, pass one of these flags. Either way those processes run as you, outside the run's sandbox, and their tools need an [`--allow-tools` grant](#grant-tools):

* **`--allow-real-servers`**: start the real process for each server you haven't mocked, and keep answering mocked tools from their files
* **`--mocks off`**: ignore `mocks/` entirely and start every server the plugin declares

#### Replay agent mock answers

A `type: agent` mock answers with a call to the [`--judge-model`](#command-options), so its output varies between runs and changes if you change the judge. When a run completes without an error or abort, Claude Code saves each answer an agent mock gave under the results directory in `mock-recordings/`.

Open `ADOPT.txt` there to see each recording and the `.replay/<server>/` directory to copy it into, beside the mock that produced it. After you copy a recording there, later runs answer the identical call from it with no model call. Commit `mocks/.replay/` with the rest of `mocks/` so CI runs are repeatable.
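To find the newest `ADOPT.txt` without browsing the results, a helper like this sketch can work. It assumes the default `<eval dir>/results/<timestamp>/` output location, where timestamped names sort in time order. The `show_adopt` name is hypothetical:

```bash theme={null}
# Hypothetical helper: prints the newest ADOPT.txt under an eval directory.
# Assumption: results use the default results/<timestamp>/ location.
show_adopt() {
  latest=""
  # Globs expand in sorted order, so the last match is the newest timestamp.
  for f in "${1:-evals}"/results/*/mock-recordings/ADOPT.txt; do
    if [ -f "$f" ]; then latest=$f; fi
  done
  if [ -n "$latest" ]; then
    cat "$latest"
  else
    echo "no recordings found"
  fi
}

show_adopt evals
```

Copy each recording to the destination that file names rather than guessing the path.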

## Run evals

Once a suite exists, `claude plugin eval` runs it. You choose which plugin and cases run with the target argument, grant any tools the cases need beyond the read-only set with `--allow-tools`, and control run count, models, cost, and output with the other options.

### Choose what to evaluate

Most of the time you run `claude plugin eval .` from the plugin root, which loads the plugin in the current directory and runs every case in its suite. To run a single case file, or to evaluate a plugin you installed rather than one you're developing, pass a different target:

| Target | What runs |
| :- | :- |
| A plugin's root directory, such as `.` | Every case under its eval directory, with that plugin loaded |
| A single `prompt.md` or `case.yaml` file | That case, with its enclosing plugin loaded |
| An installed plugin by name, `name` or `name@marketplace` | The plugin and the cases in its eval directory, read [in place or from the installed copy](/docs/en/plugins/loading#in-place-and-copied-plugins). Results are written under `./evals/results/` in your current directory, or `./<dir>/results/` with `--eval-dir` |
| `name@skills-dir` | The same, for a [skills-directory plugin](/docs/en/plugins/loading#plugins-shared-through-a-repository) |
| `name@inline` | Every case of a plugin folder that you load with [`--plugin-dir`](/docs/en/cli-reference#cli-flags). Use the name in the plugin's `plugin.json`, as in `claude --plugin-dir ./src plugin eval my-plugin@inline`. Requires Claude Code v2.1.349 or later |
| Omitted | The current directory as a path |

Add `--case <glob>` to filter by case name and `--tag <tag>` to keep cases with any of the given tags.

Put the target before `--tag`, `--allow-tools`, `--disallow-tools`, and `--json`. The first three take a list and `--json` takes an optional path, so a target placed after any of them is read as that option's value instead of as the target.
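A wrapper script can enforce that order. In this sketch, the `run_tagged` helper and the tag names are hypothetical:

```bash theme={null}
# Hypothetical helper: run_tagged <target> <tag>...
# The target goes first so --tag can't read it as another tag.
run_tagged() {
  target=$1
  shift
  claude plugin eval "$target" --tag "$@"
}

# Wrong order: in `claude plugin eval --tag smoke .` the "." becomes a tag.
```

For example, `run_tagged . smoke release` keeps the cases tagged `smoke` or `release`.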

### Grant tools

To let cases use `Bash`, `Write`, `Edit`, `WebFetch`, or `WebSearch`, grant them with `--allow-tools`, which applies to every case in the run.

This example grants `Write`, `Edit`, and shell commands that start with `npm test`:

```bash theme={null}
claude plugin eval . --allow-tools Write Edit "Bash(npm test *)"
```

Runs don't stop to ask for permission. If a built-in tool needs a grant you didn't give, Claude Code removes it from the session. When a case asked for a tool you didn't grant, the progress output lists it as `not granted`.

Claude Code pre-approves these tools without a grant:

* The read-only tools the case lists in its `allowed_tools` field, from `Read`, `Glob`, `Grep`, `Skill`, `Agent`, `TodoWrite`, and the task tools `TaskCreate`, `TaskGet`, `TaskList`, `TaskUpdate`, and `TaskStop`
* [Mocked](#mock-mcp-servers) MCP tools

To let Claude call your plugin's real MCP servers, do both of these:

* Pass `--allow-real-servers` to start the servers that have no mock files, or `--mocks off` to start all of them.
* Grant their tools by name, in the form `mcp__plugin_<plugin>_<server>__<tool>`, such as `--allow-tools "mcp__plugin_my-plugin_github__*"`.
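Both steps can be sketched together. The helper names are hypothetical, and the sketch builds the grant in the `mcp__plugin_<plugin>_<server>__<tool>` form:

```bash theme={null}
# Hypothetical helper: mcp_grant <plugin> <server> [tool], tool defaults to "*".
mcp_grant() {
  printf 'mcp__plugin_%s_%s__%s\n' "$1" "$2" "${3:-*}"
}

# Hypothetical helper: start unmocked servers and grant one server's tools.
run_with_real_server() {
  claude plugin eval . --allow-real-servers --allow-tools "$(mcp_grant "$1" "$2")"
}

mcp_grant my-plugin github   # mcp__plugin_my-plugin_github__*
```

Keep the grant quoted so your shell doesn't expand the `*` against file names.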

A [mod](/docs/en/plugins/mods/overview) in the plugin can [allow a call that goes beyond a grant](#plugin-hook-approvals), unless Claude Code's [built-in guard](/docs/en/plugins/mods/admin#know-what-happens-by-default) blocks it.

#### Pre-approve reads from another path

To pre-approve reads under a folder such as `/data`, grant a [`Read` rule](/docs/en/permissions#read-and-edit) with a leading `//`, as in `--allow-tools "Read(//data/**)"`. On native Windows, the same grant for `C:\data` is `Read(//c/data/**)`. Listing `Read`, `Glob`, or `Grep` alone doesn't pre-approve every path on your machine.
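This sketch builds the rule from an absolute path in either form. The `read_rule` helper is hypothetical, and it assumes other Windows paths follow the same pattern as `C:\data`: a lowercase drive letter and forward slashes:

```bash theme={null}
# Hypothetical helper: turns an absolute path into a Read rule.
# Assumption: Windows paths map to /<lowercase drive>/<path with slashes>.
read_rule() {
  rule_path=$1
  case "$rule_path" in
    [A-Za-z]:\\*)
      drive=$(printf '%s' "$rule_path" | cut -c1 | tr '[:upper:]' '[:lower:]')
      rest=$(printf '%s' "$rule_path" | cut -c3- | tr '\\' '/')
      rule_path="/$drive$rest"
      ;;
  esac
  # The extra leading slash produces the required // prefix.
  printf 'Read(/%s/**)\n' "${rule_path%/}"
}

read_rule /data       # Read(//data/**)
read_rule 'C:\data'   # Read(//c/data/**)
```

Pass the result in quotes, as in `--allow-tools "$(read_rule /data)"`.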

#### Shell grants need a sandbox

When you grant `Bash` in any form, every command runs under Claude Code's [OS-level sandbox](/docs/en/sandboxing). Writes are confined to the run's workspace, your home directory and Claude Code configuration are unreadable, and network access is limited to domains you grant with `--allow-tools "WebFetch(domain:example.com)"`. If you grant Bash or PowerShell on a machine with no sandbox backend, Claude Code refuses each run rather than running it unconfined, and the case shows a run error and usually scores 0. Native Windows has no backend, so run shell-granting suites under WSL2; on Linux, install `bubblewrap` and `socat` first. See the [sandboxing prerequisites](/docs/en/sandboxing).
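On Linux, a quick preflight can catch missing packages before any run is refused. This is a minimal sketch that only checks whether the commands are on `PATH` (the `bubblewrap` package installs `bwrap`), which doesn't prove the sandbox will start. The `missing_commands` helper is hypothetical:

```bash theme={null}
# Hypothetical helper: prints each argument that isn't a command on PATH.
missing_commands() {
  for cmd in "$@"; do
    command -v "$cmd" >/dev/null 2>&1 || echo "$cmd"
  done
}

# Assumption: presence on PATH is a first check, not a full sandbox test.
if [ "$(uname -s)" = "Linux" ]; then
  for cmd in $(missing_commands bwrap socat); do
    echo "install before granting Bash: $cmd"
  done
fi
```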

#### Shell grants refused on a managed machine

When shell-granting runs are refused on a machine your organization manages, a `sandbox` key in its [managed settings](/docs/en/managed-settings) can be the cause. The error begins `A shell tool (Bash or PowerShell) was granted but this machine cannot confine it (no sandbox backend on this platform, or it is not installed)`.

When a managed key is the cause, the message ends with `this machine's managed settings:` and the key, which the per-run progress line cuts off:

* **Without `--json`**: read it from the summary table's `NOTES` column, as in `sandbox.enabled is false`
* **Under `--json`**: read it from the [JSON result](#json-result), in the run's `error` field
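For the `--json` case, a text search finds the key without depending on the result's structure. This sketch assumes the phrase appears unescaped in the file and that the key text contains no double quotes. The `managed_cause` helper is hypothetical:

```bash theme={null}
# Hypothetical helper: prints each distinct managed-settings cause in a result file.
# Assumption: the phrase is unescaped and runs to the end of the JSON string.
managed_cause() {
  grep -o "this machine's managed settings:[^\"]*" "$1" | sort -u
}
```

Run it as `managed_cause results.json`. No output suggests the refusal has another cause, such as a missing sandbox backend.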

Ask your administrator whether that setting can change for your machine, or drop the shell grant from that run.

### Remove a built-in tool from runs

To remove a built-in tool from every case, pass its [exact name](/docs/en/tools-reference) to `--disallow-tools`. For one case, list the name in that case's [`disallowed_tools`](#prompt-md-fields) field. Removing tools requires Claude Code v2.1.299 or later.

Leaving `Agent` out of `allowed_tools` doesn't remove it; Claude can still call it.

To remove `Agent` and `TaskStop` from every case, run this in your shell:

```bash theme={null}
claude plugin eval . --disallow-tools Agent TaskStop
```

The output lists both tools after `Removed from Claude's tools in every case`.
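For a single case, the frontmatter might look like this sketch. It assumes `disallowed_tools` takes a YAML list like `allowed_tools`; the case name `no-subagents` and the prompt are hypothetical:

```bash theme={null}
# Hypothetical case. Assumption: disallowed_tools is a YAML list of tool names.
mkdir -p evals/no-subagents
cat > evals/no-subagents/prompt.md <<'EOF'
---
allowed_tools: [Read, Grep, Skill]
disallowed_tools: [Agent]
---

Write me a commit message for this change: I removed an unused import.
EOF
```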

### Command options

This table covers the options for run count, models, scoring, cost, tool grants, mocks, and output. Run `claude plugin eval --help` for the complete list, which also includes `--case`, `--tag`, `--eval-dir`, `--no-scaffold`, `--report`, and `--verbose`.

| Option | Default | Effect |
| :- | :- | :- |
| `--runs <n>` | Each case's `runs`, else 3 | Runs per case per arm |
| `-j`, `--concurrency <n>` | `1` | Run up to this many agent runs at once, from 1 to 8. They share your account's rate limit, so this shortens wall-clock time rather than raising throughput past that limit. Results keep case order |
| `--model <model>` | Each case's `model`, else `ANTHROPIC_MODEL` if set, else Claude Code's default | Model for the agent under test. Pin it in CI so a model rollout isn't mistaken for a plugin regression |
| `--judge-model <model>` | The model for [background tasks](#grade-the-result) | Model for `llm` and `baseline` graders |
| `--ablation <mode>` | Decided per case; see [Score against the no-plugin baseline](#compare-against-a-no-plugin-baseline) | Whether to also run each case without the plugin to measure what it adds. `none` runs one arm; `with-without` adds the no-plugin baseline |
| `--threshold <0..1>` | `1.0` | A case passes when its with-arm score is at least this. Any case below it makes the command exit 1 |
| `--max-cost-usd <usd>` | No ceiling | A ceiling on the run's list-price cost estimate, not on plan usage. Checked before each run starts. Once spent, nothing further starts; runs that already started finish, so spend can pass the ceiling by those runs. If any run is left unstarted, the command exits 2 with partial results |
| `--allow-tools <tools...>` | None | Grant tools beyond the read-only set. See [Grant tools](#grant-tools) |
| `--disallow-tools <tools...>` | None | Remove built-in tools from every case. See [Remove a built-in tool from runs](#disallow-tools) |
| `--scaffold` | Off | Run each case's [`scaffold_script`](#add-setup-or-history-with-case-yaml) |
| `--trust-plugin` | Off | Skip the first-run trust prompt for a plugin whose code and suite you'd run yourself. Pass it in CI so the job is never refused by or left waiting at the prompt. See [What a run can access](#security) |
| `--mocks <mode>` | `record` | `record` answers MCP tool calls from [mocks](#mock-mcp-servers) and saves agent-mock answers for replay. `off` ignores mocks and starts the plugin's real MCP servers |
| `--allow-real-servers` | Off | With `--mocks record`, also start the plugin's real MCP servers for servers that have no mock |
| `--json [path]` | Off | Print the [result document](#json-result) to stdout, or write it to a path ending in `.json`. The run is quiet: no progress lines or summary table |
| `--output-dir <dir>` | `<eval dir>/results/<timestamp>/` | Where `aggregate-result.json` and `report.html` go |
| `--no-publish` | | Keep the HTML report local. See [HTML report](#html-report) |
| `--publish-report` | | Publish the report even where it would stay local by default, such as a run a Claude Code session started |
| `--keep-temp` | Off | Keep every run's sandbox directory and print its path, for debugging what Claude produced |

### Run evals in CI

In your CI job, run the suite with `--json` to write the result for archiving, and fail the build on the exit code. Pass `--trust-plugin` so the job never waits at the [first-run trust prompt](#security), pin both models so scores are comparable over time, keep the report local, and set a cost ceiling:

```bash theme={null}
claude plugin eval . \
  --trust-plugin \
  --json results.json \
  --threshold 0.8 \
  --model claude-sonnet-5 \
  --judge-model claude-haiku-4-5 \
  --no-publish \
  --max-cost-usd 20
```

The job's exit code tells you what happened:

| Exit code | Meaning |
| :- | :- |
| 0 | The suite passed: every case scored at or above `--threshold` and nothing else failed the run |
| 1 | The suite failed. For example, a case scored below the threshold, a case file failed to load, or a run failed to start or [ended on an API error](#runs-ended-on-an-api-error). Other causes include no cases found, no way to ask you to trust the plugin directory, an invalid option, and a failed `--json` write |
| 2 | Partial run: the `--max-cost-usd` ceiling was hit, or your credential was rejected before or at the first run. `results.json` is still written with `partial: true` and the reason |
| 130 | Interrupted. Partial results are written |
| 143 | Terminated, such as by a CI timeout |

The with-minus-without delta is reported but never changes the exit code. Problems writing or publishing the HTML report don't change it either.
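
If your CI log should say why the job stopped, you can map the exit codes to messages. This is a minimal sketch: the function name `run_eval_gate` and the message wording are made up for illustration, while the flags and codes come from this page.

```bash theme={null}
# Hypothetical wrapper: runs the suite, prints a one-line verdict,
# and returns the original exit code so the CI step still fails.
run_eval_gate() {
  local code=0
  claude plugin eval . --trust-plugin --json results.json "$@" || code=$?

  case "$code" in
    0)       echo "evals passed" ;;
    1)       echo "evals failed" ;;
    2)       echo "partial run: cost ceiling hit or credential rejected" ;;
    130|143) echo "evals interrupted or terminated" ;;
    *)       echo "unexpected exit code $code" ;;
  esac
  return "$code"
}
```

Call it with the remaining options, such as `run_eval_gate --threshold 0.8 --no-publish --max-cost-usd 20`. Returning the code unchanged keeps a partial run distinguishable from a real failure.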

To see why a case scored low, run it locally without `--json` so the per-run progress and grader lines print.
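
One way to keep that local run cheap is to narrow it to a single case, run, and arm. This sketch assumes you run it from the plugin root; `debug_case` is a hypothetical helper name, not part of the CLI.

```bash theme={null}
# Hypothetical helper: one case, one run, no baseline arm.
# --keep-temp prints the sandbox path so you can inspect what Claude produced.
debug_case() {
  claude plugin eval . --case "$1" --runs 1 --ablation none --keep-temp --no-publish
}
```

For example, `debug_case 'release-*'` runs the cases whose names match that placeholder glob. Quote the glob so your shell doesn't expand it first.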

A CI runner also needs these in place:

* **Install and credentials**: install Claude Code and put [credentials in the environment](/docs/en/authentication), such as `ANTHROPIC_API_KEY` or your cloud provider's variables.
* **Trust**: pass `--trust-plugin` unless Claude Code already trusts the checkout directory. Otherwise the job needs the [first-run trust prompt](#trust-the-plugin-directory), and a run that can't ask is refused with exit 1.
* **`init` in CI**: `claude plugin eval init` needs a terminal to ask you its questions; in CI, run `claude plugin eval init --bare <name>` to get the blank template.

To keep costs predictable, limit suites that run on every change to graders that don't call a judge, and use `--ablation none` where you don't need `Δ`. To keep trends comparable, leave `partial: true` documents and runs with `skippedPaidGraders` out of any trend you chart.
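
One possible split is a cheap job on every change and a fuller job on a schedule. This sketch assumes you've added a `quick` tag to the cases whose graders don't call a judge; the tag, the function names, the output file names, and the cost ceiling are placeholders.

```bash theme={null}
# Every change: only cases tagged "quick" (assumed tag name), one arm, one run each.
quick_evals() {
  claude plugin eval . --trust-plugin --no-publish \
    --tag quick --ablation none --runs 1 --json quick.json
}

# Scheduled: every case, with the no-plugin baseline and a cost ceiling.
full_evals() {
  claude plugin eval . --trust-plugin --no-publish \
    --ablation with-without --max-cost-usd 20 --json full.json
}
```

A single run per case is noisier than the default three, so chart trends from the scheduled job rather than the quick one.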

## Read the results

Every run with at least one case writes a `results/<timestamp>/` directory inside the eval directory, containing `aggregate-result.json` and `report.html`, unless you pass `--output-dir`. For a path target, that directory is under the plugin; for a plugin you named, it's under your current directory, as the [target table](#choose-what-to-evaluate) shows. The summary table, the JSON, and the report all render the same result data.

### HTML report

`report.html` is a single self-contained file that makes no external requests, so you can attach it to a CI job or open it from disk. This example is the top of a report for a three-case suite run with `--threshold 0.8`; the cost shown is a list-price estimate and varies with the model and the number of cases:

![Top of an eval report: a verdict line reading "Plugin effect: +33.3 pts vs baseline, improved 2, flat 1, regressed 0 of 3 cases", five summary tiles for suite score, ablation delta, baseline score, cases passing the threshold, and perfect runs, then the first case with its delta, score bar, and one run whose two graders both show pass](https://mintcdn.com/claude-code/qq7LHDi_F0aeFHgk/images/plugin-eval-report.png?fit=max\&auto=format\&n=qq7LHDi_F0aeFHgk\&q=85\&s=106eb6e6a70a6565f891ea3a4564f87d)

Read it from the top down:

* **The verdict line and tiles** answer whether the plugin helped across the whole suite. Suite score is the mean of the per-case with-plugin scores, Ablation Δ is how far that is above or below the baseline score, and Cases counts how many met the threshold. Perfect runs is the share of with-plugin runs where every grader passed.
* **Each case card** shows the case's own `Δ` and with-plugin score, with a tick on the bar at the threshold. A case whose `Δ` is negative gets a red left edge, so regressions stand out when you scroll.
* **Inside a case**, the with-plugin runs come first and the baseline runs after. Each run lists its graders with a pass or fail chip. A failed grader is already expanded with its explanation, and an `llm` grader also shows the judge's votes and the evidence it was shown, which is where you find out why a run scored low. Graders that don't count toward the score, such as `tool_used: Skill`, carry a `plugin-fired indicator` badge.
* **Prompt and Graders**, below the runs, show the case's prompt and each grader's rubric or pattern, so someone reading the report without the suite can see what was asked and what counted as good.

If you're signed in with a claude.ai subscription and [artifacts](/docs/en/artifacts) are available for your account, Claude Code also publishes the report as a private artifact and prints `Published: <url>`. Pass `--no-publish` to keep it local. If no `Published:` line appears, such as with API-key authentication, the local file is the report.

A run that a Claude Code session started, such as when you ask Claude to run the suite for you, also stays local, and its `Report:` line says `kept local`. Add `--publish-report` to that command to publish it.

### JSON result

To check results from a CI script, parse `aggregate-result.json` or the `--json` output. Both are the same document, with `schemaVersion: 1`. Later Claude Code versions can add fields, so write your script to ignore any it doesn't recognize.

These are the fields a gating script usually reads. The document also carries the suite configuration, every grader definition, and per-run grader results with explanations and evidence:

| Field | Meaning |
| :- | :- |
| `partial`, `partialReason` | When the suite didn't finish, `partial` is `true` and `partialReason` is `cost_ceiling`, `interrupted`, or `auth_failed`. Leave partial results out of trend charts |
| `aggregates.overallScore` | Mean case score across the suite |
| `aggregates.casesPassed`, `aggregates.casesTotal` | Cases at or above `--threshold`, and the total |
| `aggregates.meanDelta` | Mean `Δ` across cases in a two-arm run |
| `cases[].name` | Case name |
| `cases[].aggregates.score` | Mean with-arm run score for the case |
| `cases[].aggregates.delta` | With-arm score minus without-arm score. Omitted when the case ran one arm or the arms aren't comparable |
| `cases[].arms.with[].error` | `null`, or why a run ended abnormally, such as `timed out after 300s`. Some of these runs are still graded on what they produced. A run that [ended on an API error](#runs-ended-on-an-api-error) scores 0 without grading |
| `cases[].arms.with[].aborted` | Present when a [mock](#mock-mcp-servers) stopped the run through `expect:`, `abort_when`, or the [agent-mock call budget](#mock-call-budget-exceeded), with `server`, `tool`, and `reason`. The run scores 0 and `error` stays `null` |
| `cases[].arms.with[].pluginHookApprovals` | Requires Claude Code v2.1.327 or later. Present when the run recorded calls that a [mod](/docs/en/plugins/mods/overview) in the plugin allowed [beyond the run's own permission check](#plugin-hook-approvals). `approved` names the tool for each of those calls that ran, and `refused` names the tool for each one the run recorded as refused |
| `cases[].arms.with[].skippedPaidGraders` | `true` when the cost ceiling skipped this run's judge graders, so its score isn't comparable |
| `costUsd`, `durationSeconds`, `claudeVersion` | Estimated cost at list price including judge calls, wall-clock seconds, and the Claude Code version that ran the suite |
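
Because `Δ` never changes the exit code, a job that should fail on regressions has to read it from the JSON. This is a minimal sketch that assumes `jq` is installed; the two function names are hypothetical, and the field paths come from the table above.

```bash theme={null}
# Hypothetical helper. Succeeds when the result is safe to chart:
# the suite finished and no with-arm run skipped its judge graders.
is_comparable() {
  jq -e '
    (.partial != true)
    and ([.cases[].arms.with[]? | select(.skippedPaidGraders == true)] | length == 0)
  ' "$1" > /dev/null
}

# Hypothetical helper. Prints each case that scored lower with the plugin.
# delta is omitted for one-arm cases, so a missing value is treated as 0.
regressed_cases() {
  jq -r '.cases[] | select((.aggregates.delta // 0) < 0) | .name' "$1"
}
```

To fail the job on any regression, run `[ -z "$(regressed_cases results.json)" ]` after the suite. Both filters read only the fields they name, so fields added in later versions don't affect them.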

## What a run can access

`claude plugin eval` loads the target plugin's skills, hooks, and agents and runs its eval suite on your machine, as you. Pointing it at a plugin is the same trust decision as `claude --plugin-dir`, so only evaluate plugins you trust.

The isolation described in this section limits what the agent under test can reach; it isn't a boundary against the plugin's own code, and a suite that passes says nothing about whether the plugin is safe.

### Trust the plugin directory

When you run `claude plugin eval` against a directory you haven't trusted yet, Claude Code asks `Trust this plugin directory?` before it loads anything from it. If you answer yes inside a git repository, you trust the whole repository, for interactive sessions too.

Claude Code skips the trust prompt in these cases:

* You already trusted the directory, at this prompt or in an interactive `claude` session
* You pass the name of an installed plugin or a skills-directory plugin as the [target](#choose-what-to-evaluate)
* You pass `--trust-plugin`, which is only for a plugin you'd run on your own machine

Otherwise, when stdin or stdout isn't a terminal, or under `--json`, Claude Code can't ask and the command exits 1.

If someone else wrote any part of the plugin, or you start its [real MCP servers](#mock-mcp-servers), treat its scores as advisory. Hooks and servers run outside the agent's sandbox and could modify the files the graders read.

### Opt in to scaffold scripts and extra tools

Some parts of the plugin and suite run only when you pass their flag for that run:

* A case's [`scaffold_script`](#add-setup-or-history-with-case-yaml) with `--scaffold`
* [Tools beyond the read-only set](#grant-tools) with `--allow-tools`

A case's `allowed_tools` field and a skill's own `allowed-tools` frontmatter can't substitute for either flag or widen what it grants. A [mod](/docs/en/plugins/mods/overview) in the plugin can still [allow a call that goes beyond a grant](#plugin-hook-approvals), unless Claude Code's [built-in guard](/docs/en/plugins/mods/admin#know-what-happens-by-default) blocks it.
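
As a sketch, a suite whose cases build fixtures and then modify files might opt in to both for one run. The helper name and the choice of `Write` and `Edit` are assumptions; grant only the tools your cases need.

```bash theme={null}
# Hypothetical helper. The target goes first: --allow-tools accepts several
# values, so a trailing path could be read as another tool name (assumption).
run_with_fixtures() {
  claude plugin eval "$1" --scaffold --allow-tools Write Edit
}
```

For example, `run_with_fixtures ./plugins/formatter` applies both opt-ins to that run only.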

### How runs are isolated

Each run gets a temporary home directory, working directory, and Claude Code configuration, and the agent under test runs there as a `claude -p` child process with your plugin loaded. Keep these consequences in mind when you write cases:

* **Personal and project Claude Code configuration files don't load.** Ship any skills, agents, hooks, or MCP servers a case depends on in the plugin under test, since a [`scaffold_script`](#add-setup-or-history-with-case-yaml) can supply only files and git state.
  * **Personal**: your user settings file, hooks, `CLAUDE.md` files, MCP servers, other installed plugins, memory, and skills are absent.
  * **Project**: no `.claude/` directory, `CLAUDE.md`, or `.mcp.json` loads from above the workspace or inside it, even one a `scaffold_script` wrote. Directories in `add_dirs` grant read access only.
* **Most of your shell environment is withheld.** Only an [allowlist](#prompt-md-fields) and `EVAL_*` variables reach the run.
* **Managed policy can still restrict a run.** Restrictions in [managed settings](/docs/en/managed-settings) that an administrator deployed to the machine apply inside a run, so results on a managed machine can differ from those on an unmanaged one.
* **The Artifact tool is off.** A skill that publishes an [artifact](/docs/en/artifacts) can be graded only on what it produces before that step.
* **The case definitions are hidden from the agent.** A run can't read the eval directory, so Claude can't see the case's prompt, its graders, or sibling cases.
* **No network sandbox outside shell commands.** Shell commands you grant run under the sandbox's network rules. A `WebFetch(domain:…)` grant reaches that domain directly, and the plugin's own hooks and real MCP servers can reach any host.
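
Since most of your environment is withheld, a plugin script that reads its own variable may find it unset during a run. One way to handle that is to fall back to an `EVAL_*` variable. In this sketch, `MY_TOOLCHAIN`, `EVAL_TOOLCHAIN`, the `stable` default, and the function name are all hypothetical.

```bash theme={null}
# Inside a plugin script (hypothetical names): prefer the normal variable,
# then the EVAL_* one that reaches eval runs, then a default.
resolve_toolchain() {
  echo "${MY_TOOLCHAIN:-${EVAL_TOOLCHAIN:-stable}}"
}
```

You would then start the suite with `EVAL_TOOLCHAIN=nightly claude plugin eval .`, or set the variable in a case's `env` field.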

## Eval suite reference

Everything an eval suite can contain lives under the plugin's eval directory, `evals/` unless you [configured another](#use-a-different-eval-directory). A directory counts as a case when it holds a `prompt.md` or a `case.yaml`, and a case without at least one grader fails to load with an `invalid case.yaml` error that names `graders`. This tree shows every file `claude plugin eval` reads or writes in the eval directory:

```text theme={null}
evals/
├── <case>/                        # one directory per case; nest under a non-case directory to group
│   ├── prompt.md                  # frontmatter: case and run fields; body: the prompt
│   ├── case.yaml                  # optional: context.* fields, or the whole case in one file
│   ├── graders/
│   │   └── <name>.md              # one grader per file; frontmatter: type and options; body: rubric
│   ├── mocks/                     # optional: mocks for this case only, same layout as below
│   └── <fixtures, scripts, transcripts referenced by case.yaml>
├── mocks/                         # optional: suite-wide MCP mocks
│   ├── <server>/
│   │   ├── <tool>.md              # one mocked tool; body: the tool result
│   │   ├── _server.md             # optional: one agent that answers several tools
│   │   ├── _tools.json            # optional: saved tools/list response for real descriptions and schemas
│   │   └── fixtures/              # files inserted with {{file:fixtures/...}}
│   └── .replay/<server>/          # adopted agent-mock recordings, answered without a model call
└── results/<timestamp>/           # written by each run; add results/ to .gitignore
    ├── aggregate-result.json
    ├── report.html
    └── mock-recordings/           # agent-mock answers from clean runs, with ADOPT.txt
```

### prompt.md frontmatter

`prompt.md` frontmatter accepts these fields. An unknown key is an error:

| Field | Default | Purpose |
| :- | :- | :- |
| `schema_version` | `"1.1"`, set for you | Case format version. Cases written as `prompt.md` get it automatically, so you rarely set it |
| `name` | The directory name | Case name. `--case` globs match it and the report keys on it |
| `description` | | For humans. Not used at run time |
| `tags` | `[]` | Labels for `--tag` filtering. A case runs if any of its tags matches |
| `plugins` | The nearest enclosing plugin | Plugin directories under test, relative to the case directory. Set `plugins: ["../.."]` when auto-detection doesn't find your plugin; see [the plugin didn't load](#the-baseline-arm-shows-no-plugin-or-delta-is-zero) |
| `runs` | `3` | Runs per arm, 1 to 50. `--runs` overrides it |
| `expected_outcome` | | For humans. Not used at run time |
| `model` | The child session's default | Model for the agent under test. `--model` overrides it |
| `max_turns` | `10` | Turn cap, up to 200. Hitting it is recorded as a run error and usually lowers the score, so set it generously |
| `timeout_seconds` | `300` | Wall-clock cap per run, up to 3600 |
| `allowed_tools` | `[]` | Tools the case wants, such as `[Read, Glob, Grep, Skill]`. See [Grant tools](#grant-tools) |
| `disallowed_tools` | | Exact built-in tool names to [remove from this case](#disallow-tools), such as `[Agent, TaskStop]` |
| `append_system_prompt` | | Text appended to the child session's system prompt |
| `env` | `{}` | Extra environment variables for the child session. Keys must match `EVAL_[A-Z0-9_]*`; any other key fails the run. The run inherits only an allowlist from your shell: basics such as `PATH` and locale, proxy and certificate settings, the variables that select and authenticate your model provider, most `ANTHROPIC_*` and `CLAUDE_CODE_*` configuration, and `EVAL_*`. To pass the plugin anything else, such as a toolchain setting, export it as an `EVAL_*` variable |
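
This sketch writes a small case that uses several of these fields, plus the one grader a case needs in order to load. The case name, tag, prompt, rubric, and `EVAL_AUDIENCE` variable are placeholders.

```bash theme={null}
# Hypothetical case; run from the plugin root.
case_dir=evals/release-notes
mkdir -p "$case_dir/graders"

# Frontmatter holds the case and run fields; the body is the prompt.
cat > "$case_dir/prompt.md" <<'EOF'
---
description: Release notes explain the fix to users
tags: [smoke]
runs: 5
max_turns: 20
allowed_tools: [Read, Glob, Grep, Skill]
env:
  EVAL_AUDIENCE: internal
---
Write release notes for a patch release that fixes a crash on startup.
EOF

# For an llm grader, the file body is the rubric.
cat > "$case_dir/graders/mentions-fix.md" <<'EOF'
---
type: llm
---
The release notes state that the startup crash is fixed.
EOF
```

`name` is omitted, so the case takes its directory name, `release-notes`.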

### case.yaml fields

`case.yaml` is an alternative or companion to `prompt.md`: it describes a case in YAML and adds the fields that point at other files. It requires `schema_version: "1.1"` and `name`. The `prompt.md` fields `description`, `tags`, `plugins`, `runs`, and `expected_outcome` go at the top level; `model`, `max_turns`, `timeout_seconds`, `allowed_tools`, `disallowed_tools`, `append_system_prompt`, and `env` go under `execution:`.

When both files exist, `prompt.md` frontmatter overrides the matching `case.yaml` fields other than `disallowed_tools`, where the two lists combine. The `prompt.md` body is the prompt, and `graders/*.md` are added after any graders listed in `case.yaml`.

These fields exist only in `case.yaml`:

| Field | Purpose |
| :- | :- |
| `context.scaffold_script` | A Bash script in the case directory that runs in the empty workspace before Claude starts, to create fixture files or a git repository. It runs only when you pass [`--scaffold`](#add-setup-or-history-with-case-yaml), with a minimal environment and a 120-second limit, and a non-zero exit fails the run |
| `context.history_file` | A `.jsonl` transcript in the case directory to resume. The case's prompt becomes the next user turn |
| `context.add_dirs` | Directories inside the case directory that Claude may read during the run, granted read-only |
| `execution.prompt` | The prompt, when you keep the whole case in `case.yaml` and omit `prompt.md` |
| `graders` | A list of graders, each with a `name` plus the same keys a `graders/*.md` file takes in frontmatter. For `llm` graders, put the rubric in `criteria` |
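
A whole case can live in `case.yaml`. This sketch shows where each group of fields goes; the case name, file names, prompt, and pattern are placeholders, and it assumes `scaffold_script` takes a path relative to the case directory.

```bash theme={null}
# Hypothetical case; run from the plugin root.
case_dir=evals/fix-typo
mkdir -p "$case_dir"

# Runs in the empty workspace before Claude starts, only with --scaffold.
cat > "$case_dir/scaffold.sh" <<'EOF'
#!/usr/bin/env bash
set -eu
printf 'Install teh plugin.\n' > README.md
EOF

cat > "$case_dir/case.yaml" <<'EOF'
schema_version: "1.1"
name: fix-typo
runs: 3
context:
  scaffold_script: scaffold.sh   # assumed relative to the case directory
execution:
  prompt: Fix the typo in README.md.
  max_turns: 15
  allowed_tools: [Read, Edit]
graders:
  - name: typo-fixed
    type: regex
    pattern: 'Install the plugin'
    target: { source: file, path: README.md }
EOF
```

Run it with `claude plugin eval . --case fix-typo --scaffold --allow-tools Edit`. The grader reads the file's contents because `README.md` comes from the scaffold, so it wouldn't count as a file Claude created.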

### Grader frontmatter

Every grader file under `graders/` takes these keys in frontmatter, plus the options for its type. The grader's name is the filename without `.md`:

| Key | Default | Purpose |
| :- | :- | :- |
| `type` | required | One of the [grader types](#grader-types) |
| `weight` | `1` | Relative weight in the run's score. Any positive number |
| `arm` | unset | `with-only` excludes the grader from scoring in a [two-arm run](#compare-against-a-no-plugin-baseline); `both` forces a grader Claude Code would otherwise exclude to be scored in both arms |
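
For example, you might weight the outcome check more heavily and keep a check that only the plugin could pass out of the comparison. This is a sketch with placeholder names, rubric, and pattern, and it assumes a `regex` grader file needs no body.

```bash theme={null}
# Hypothetical graders; run from the plugin root.
graders=evals/summarize/graders
mkdir -p "$graders"

# Grader "accurate": three times the default weight.
cat > "$graders/accurate.md" <<'EOF'
---
type: llm
weight: 3
---
The summary states the main decision and doesn't invent details.
EOF

# Grader "plugin-footer": excluded from scoring in a two-arm run, because the
# baseline can't know about a footer that only the plugin's skill asks for.
cat > "$graders/plugin-footer.md" <<'EOF'
---
type: regex
pattern: 'Summarized by my-plugin'
arm: with-only
---
EOF
```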

#### What a grader can look at

`regex` graders take a `target` and `llm` graders take a `focus`. Both accept the same values:

| Value | What the grader sees |
| :- | :- |
| `last_message` | Claude's final response text. This is the default |
| `trace` | The session as JSON, one message per line. A `regex` grader sees every message; an `llm` judge sees only the first 12 and last 12 messages. Quotes and newlines inside it are JSON-escaped, so a regex matches `\"` rather than `"` |
| `files` | The list of paths Claude created during the run, one per line. Not their contents, and not files that a scaffold created or that Claude only modified |
| `{ source: file, path: <path> }` | The contents of one file in the workspace after the run. Use this to grade what the plugin produced. A PNG, JPEG, GIF, or WebP file is shown to an `llm` judge as an image. An `llm` judge refuses other binary files such as `.pptx` or PDF; render them to an image or write them out as text and grade that |
| `mock_calls` | Each call Claude made to a [mocked MCP tool](#mock-mcp-servers), with its input and the mock's answer |
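
The difference between `files` and `{ source: file, path: <path> }` is easy to miss, so this sketch uses both on the same output. The case name, `NOTES.md`, and the rubric are placeholders, and it assumes a `regex` grader file needs no body.

```bash theme={null}
# Hypothetical graders; run from the plugin root.
graders=evals/meeting-notes/graders
mkdir -p "$graders"

# Sees only the list of created paths: checks that NOTES.md was created.
cat > "$graders/created-notes.md" <<'EOF'
---
type: regex
target: files
pattern: 'NOTES\.md'
---
EOF

# Sees the file's contents: checks what NOTES.md says.
cat > "$graders/notes-content.md" <<'EOF'
---
type: llm
focus: { source: file, path: NOTES.md }
---
Every action item in the notes names an owner.
EOF
```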

#### Grader types

Each grader type below lists its options and when it passes:

| Type | Options | Passes when |
| :- | :- | :- |
| `regex` | `pattern`, `flags`, `match`, `target` | The JavaScript regex `pattern` is found in the target. Set `match: not_contains` to require absence or `match: "count:N"` to require exactly N matches. Put case-insensitivity in `flags: i`; inline `(?i)` isn't supported |
| `tool_used` | `tool`, `input_match`, `min`, `max` | The number of calls to `tool` whose JSON-encoded input matches the optional `input_match` regex is between `min`, default 1, and `max`, default unlimited. To assert a tool was never called, set both `min: 0` and `max: 0` |
| `tool_order` | `before`, `after` | Both tools were called and the first matching `before` call precedes the first matching `after` call. Each is a tool name or `{ tool, input_match }` |
| `file_exists` | `path`, `exists` | A file that Claude created matches the `path` glob, or none does with `exists: false`. Only files created during the run count |
| `llm` | `criteria`, `focus` | A judge model votes PASS on the rubric in at least two of three votes. In the `.md` layout the file body is the criteria |
| `baseline` | `baseline_file`, `criteria` | A judge finds the run satisfies the criteria at least as well as the reference transcript at `baseline_file`, a `.jsonl` in the case directory |
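
These sketches cover three checks that don't call a judge: a tool that must never run, a required order of calls, and an exact match count. The case name, grader names, and patterns are placeholders, and the files assume these grader types need no body.

```bash theme={null}
# Hypothetical graders; run from the plugin root.
graders=evals/update-readme/graders
mkdir -p "$graders"

# Passes only when Bash is never called: min defaults to 1, so set both bounds.
cat > "$graders/no-shell.md" <<'EOF'
---
type: tool_used
tool: Bash
min: 0
max: 0
---
EOF

# Passes when the first Read precedes the first Edit whose input names README.md.
cat > "$graders/read-before-edit.md" <<'EOF'
---
type: tool_order
before: Read
after: { tool: Edit, input_match: 'README\.md' }
---
EOF

# Passes when the final reply has exactly three "Step N:" labels, in any case.
cat > "$graders/three-steps.md" <<'EOF'
---
type: regex
pattern: 'step \d+:'
flags: i
match: "count:3"
---
EOF
```

Single-quoted YAML strings keep backslashes literal, which makes them a safer choice for patterns.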

### Mock files

A `<tool>.md` file under `mocks/<server>/` answers one tool. Its body is the tool result, with `{{input.<field>}}` and `{{file:fixtures/<name>}}` substitutions. Its frontmatter accepts these keys:

| Key | Default | Purpose |
| :- | :- | :- |
| `type` | `fixed` | `fixed` returns the body as written. `agent` treats the body as instructions for the [judge model](#command-options), which acts as the server for the run and sees earlier calls as history |
| `expect` | unset | A map from dotted input paths to a type name such as `string`, `number`, `boolean`, `array`, or `object`, a [`/regex/`](#expect-patterns), a literal, or a list of allowed literals. A call that violates it aborts the run with score 0 and is reported as `aborted` with the server, tool, and reason |
| `error` | `false` | `fixed` only. Return the body as a tool error |
| `abort_when` | unset | `agent` only. Prose listing the only conditions under which the agent may abort the run |

Two optional files sit beside the tool files in a server's directory:

* **`_server.md`**: a single `type: agent` mock that answers several tools, listed in its `tools:` frontmatter key. A `<tool>.md` for the same tool takes precedence. An `expect:` guard here is a load error unless `tools:` lists a single tool, so put the guard on the individual `<tool>.md` instead
* **`_tools.json`**: a saved `tools/list` response from the real server, so mocked tools carry their real descriptions and input schemas instead of a permissive placeholder

A case's own `mocks/` directory uses the same layout and overrides the suite's mocks file by file.
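
This sketch defines a suite-wide `fixed` mock and overrides it in one case to test how the plugin handles a failing tool. The `tracker` server, `get_issue` tool, `id` input, case name, and response bodies are hypothetical; use your plugin's real server and tool names.

```bash theme={null}
# Hypothetical server, tool, and case; run from the plugin root.
mkdir -p evals/mocks/tracker evals/tracker-down/mocks/tracker

# Suite-wide mock: echoes the requested id, and aborts the run if id isn't a number.
cat > evals/mocks/tracker/get_issue.md <<'EOF'
---
type: fixed
expect:
  id: number
---
{"id": {{input.id}}, "title": "Login fails", "state": "open"}
EOF

# Same relative path inside the case, so it replaces the suite mock for this case.
cat > evals/tracker-down/mocks/tracker/get_issue.md <<'EOF'
---
type: fixed
error: true
---
Service unavailable
EOF
```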

#### Regex patterns in expect

A `/regex/` value in `expect:` uses a small dialect that Claude Code checks when it loads the suite:

* Literal characters, `.`, escapes such as `\d`, and character classes such as `[a-z]`
* The quantifiers `*`, `+`, `?`, and the `{m,n}` forms, each on a single character, escape, or class
* An optional `^` at the start and `$` at the end
* The flags `i` and `s` only

A pattern outside the dialect, such as one with a group, alternation, a backreference, lookaround, or another flag, stops the case from loading: the case scores 0 and its error names the pattern. To allow several exact values, write a list of literals instead of an alternation.

Each pattern checks values only up to a maximum length, and a longer value counts as a violation. Quantifiers can lower that length, and a leading `^` raises it, so anchor patterns with `^` and keep quantifiers few.
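
As a sketch, this guard stays inside the dialect by anchoring the pattern, quantifying only single classes and escapes, and replacing an alternation with a list. The server, tool, input paths, and allowed values are hypothetical.

```bash theme={null}
# Hypothetical server and tool; run from the plugin root.
mkdir -p evals/mocks/tracker

cat > evals/mocks/tracker/update_issue.md <<'EOF'
---
expect:
  # Matches keys such as ABC-123; no groups or alternation.
  issue.key: '/^[A-Z]{2,5}-\d+$/'
  # A list of literals in place of /^(low|medium|high)$/, which fails to load.
  priority: [low, medium, high]
---
{"updated": true}
EOF
```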

## Troubleshooting

These are the problems authors encounter most often, keyed on what you see.

### "plugin eval is currently in early access"

Your build predates general availability of the command. Run `claude update`, then run the command again in a fresh session.

### "plugin eval is currently unavailable"

Anthropic has switched the command off server-side. Nothing on your machine turns it back on; run `claude update` and try again in a fresh session later.

### "is not a trusted plugin directory, and this run cannot stop to ask you about it"

This is the first run against a directory Claude Code doesn't trust yet, and it can't ask you because stdin or stdout isn't a terminal or you passed `--json`. Run `claude plugin eval <dir>` once in a terminal and answer the prompt, or pass `--trust-plugin` if you trust the plugin's code and suite. See [What a run can access](#security).

### "is too old for claude plugin eval"

The `git` on your `PATH` is older than 2.31, so `claude plugin eval` stopped before running any case and exited 1 with a message naming your version:

```text theme={null}
git 2.30 is too old for claude plugin eval: it ignores the environment configuration (GIT_CONFIG_COUNT, added in git 2.31) that switches off the repository's git hooks and helper programs for the run. Install git 2.31 or newer.
```

For each run, Claude Code switches off git hooks, credential helpers, and other programs a repository's git configuration can start. It does so through environment configuration that git reads only from version 2.31. An older git ignores that configuration, so the suite stops rather than scoring runs where those programs could execute. Install git 2.31 or later and run the suite again.
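
To catch this earlier on a CI image, you can check the version yourself. This sketch assumes `git --version` prints `git version X.Y.Z`; the function name is hypothetical.

```bash theme={null}
# Hypothetical check: succeeds when the git on PATH is 2.31 or later.
git_supports_eval() {
  local version major rest minor
  version=$(git --version | awk '{print $3}')  # assumed format: "git version X.Y.Z"
  major=${version%%.*}
  rest=${version#*.}
  minor=${rest%%.*}
  [ "$major" -gt 2 ] || { [ "$major" -eq 2 ] && [ "$minor" -ge 31 ]; }
}
```

For example, run `git_supports_eval || echo "git 2.31 or later is required" >&2` before the suite.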

Before v2.1.283, `claude plugin eval` didn't check the git version, and on an older git the suite ran with those programs left on.

### "cannot be evaluated where sessions load it"

You ran `claude plugin eval` in your shell with the name of a plugin installed from a marketplace you [added from a local path](/docs/en/plugins/loading#in-place-and-copied-plugins). No session could load the plugin from that marketplace now, so the command refuses with this message and exits with code 1.

```text theme={null}
Error: formatter@my-marketplace cannot be evaluated where sessions load it: no session could load it now. Its marketplace is a folder whose catalog could not be read, or lists it no more. Check the marketplace with `claude plugin marketplace list`, or pass ./<dir> to evaluate a directory.
```

The sentence after `no session could load it now.` names what failed.

Run `claude plugin marketplace list` in your shell and fix what the message names. For example, restore the marketplace directory or put the plugin's entry back in its catalog. To evaluate the plugin's source without the marketplace, pass its directory as the target, such as `claude plugin eval ./plugins/formatter`.

### "No eval cases found"

No `<case>/prompt.md` or `<case>/case.yaml` exists beneath the eval directory in effect, or your `--case` and `--tag` filters matched no case. Run from the plugin root, or run `claude plugin eval init` to create a suite.

### The baseline arm shows no plugin, or delta is zero

If the summary has no `W/OUT` column, or a case fails with "ablation requested but no plugin resolved", the usual cause is that no plugin was found for the case. If every case resumes a transcript through `context.history_file`, the missing column is expected instead, because those cases run [one arm by default](#compare-against-a-no-plugin-baseline). Otherwise, add `plugins: ["../.."]` to the case, giving the path from the case directory to the plugin directory.

If the plugin did load and `Δ` is still near zero with your `tool_used: Skill` grader failing, that's usually a real finding, meaning the skill's `description` doesn't trigger on the prompt's phrasing. Adjust the description and re-run the same suite.

### "Agent type '...' not found" for one of your plugin's agents

By default each case runs both with your plugin and without it, and the runs without it are the [no-plugin baseline](#the-no-plugin-baseline). When Claude dispatches one of your plugin's agents in a baseline run, the Agent tool call fails with `Agent type '<plugin>:<agent-name>' not found. Available agents: ...`. The list names only agents that exist without the plugin, such as the [built-in subagents](/docs/en/sub-agents#built-in-subagents).

The error is expected, since `Δ` compares your plugin's runs against the baseline. In the JSON result, the baseline runs are under `cases[].arms.without`.

> [!NOTE]
>
> In runs with your plugin loaded, Claude can dispatch one of your plugin's agents by its namespaced name, such as `my-plugin:code-reviewer` for the `code-reviewer` agent in a plugin named `my-plugin`. To skip the baseline runs, pass `--ablation none`.

### Everything scores zero although the right files were produced

Your graders target `files`, the list of created paths, when you meant the file's contents. Use `{ source: file, path: <path> }` as the `target` or `focus`.

Separately, `file_exists` counts only files created during the run, so a file the scaffold created or that Claude only edited is invisible to it; grade its contents, or use `tool_used` on `Edit`.

### A regex over the trace doesn't match text I can see

* **Wrong target**: the default `target` is `last_message`, not the trace.
* **JSON escaping**: when you do target `trace`, it's JSON per line, so quotes appear as `\"`.
* **Regex syntax**: regexes use JavaScript syntax, so put `i` in `flags` rather than writing `(?i)`.
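
You can see the escaping effect without running a suite. The line below is a made-up stand-in for a trace message, not the real trace schema, and `grep -E` stands in for the JavaScript engine because both treat `\\` as a literal backslash.

```bash theme={null}
# Hypothetical trace line: the quotes around ok are JSON-escaped.
line='{"text":"Claude said \"ok\" here"}'

# Prints whether the extended regex in $1 matches the line.
matches() {
  if printf '%s\n' "$line" | grep -Eq "$1"; then echo "match"; else echo "no match"; fi
}

matches 'said "ok"'       # no match
matches 'said \\"ok\\"'   # match
```

In a grader file, the working form would be `pattern: 'said \\"ok\\"'` with `target: trace`.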

### Tools are denied, MCP tools are missing, or Bash won't run

Built-in tools beyond the read-only set need your grant, such as `--allow-tools Bash Write`.

Your personal MCP servers don't load in a run. Runs use [mocks](#mock-mcp-servers) by default, so add a mock file for a plugin MCP tool that's missing. To use the plugin's real servers instead of mocks, follow [Grant tools](#grant-tools). Mocked cases fail on a machine with a [`managed-mcp.json`](/docs/en/managed-mcp#exclusive-control-with-managed-mcp-json) file, so run the suite on a machine without one.

If you granted Bash and the runs are still refused, read the full error, because the per-run progress line cuts it short. The full text is in the summary table's `NOTES` column, or in the run's `error` field under `--json`. See [Shell grants refused on a managed machine](#shell-grants-refused-on-a-managed-machine) when the full error names a managed setting, or [Shell grants need a sandbox](#shell-grants-need-a-sandbox) when it doesn't.

### The run exits 1 but the results look fine

When every case scored at or above `--threshold` and the command still exits 1, a line on stderr names the cause, even under `--json`. For example, a case file failed to load, or runs [ended on an API error](#runs-ended-on-an-api-error). For the other causes, see the [exit codes](#run-evals-in-ci).

The default `--threshold` is 1.0, so the command exits 1 when any case scores below perfect. Set a threshold that matches the score you require.

### "a plugin's permission hook approved calls" or "tried to allow calls"

If you see a message that a plugin's permission hook approved calls or tried to allow calls, the hook is a [mod](/docs/en/plugins/mods/overview). The mod answered `allow` for tool calls that the run's own permission check didn't allow. To stop the mod from allowing those calls, fix its [`tool.check`](/docs/en/plugins/mods/events#approve-or-refuse-a-tool-call-before-the-user-is-asked) handler and run the suite again.

### `--json output path must end in .json`

You put the target after `--json`, so it was read as the output path. Put the target first, as in `claude plugin eval . --json`, or give `--json` an explicit `.json` path.

### A grader shows passed: false under a run that scored 1.0

That grader is excluded from the score by design in a two-arm run, and its `scored` field is `false`. See [Score against the no-plugin baseline](#compare-against-a-no-plugin-baseline).

### "ended on an API error and scored 0 without grading"

This stderr warning means the API answered the last request of at least one run with an HTTP error, such as a rate limit or a plan usage limit. Such a run scores 0 with no grader results, and the command exits non-zero regardless of the scores and `--threshold`.

To fix it, find each affected run's error and resolve the cause it reports, then run the suite again:

* **Without `--json`**: the error is at the end of the run's progress line, after `error:`
* **Under `--json`**: the error is in the [JSON result](#json-result), at `cases[].arms.with[].error` or `cases[].arms.without[].error`

The warning also counts [baseline](#the-no-plugin-baseline) runs. Their scores never decide whether a case passes, so every case can pass while the command still fails. In a two-arm run, the affected case's `W/OUT` and `Δ` print as `—`. For a usage or rate limit, see [Runs fail with a usage-limit or rate-limit error](#runs-fail-with-a-usage-limit-or-rate-limit-error-partway-through).

Before v2.1.299, such a run was graded on what it had produced.
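
To list the affected runs from a JSON result, read the `error` field in both arms. This is a minimal sketch that uses only the `cases[].arms.with[].error` and `cases[].arms.without[].error` paths, where a run without an error has the field `null`; the helper name and the error text are hypothetical.

```python
import json


def run_errors(result: dict) -> list[tuple[int, str, int, str]]:
    """Return (case index, arm, run index, error) for each run with an error."""
    found = []
    for case_index, case in enumerate(result.get("cases", [])):
        arms = case.get("arms") or {}
        # "without" holds the baseline runs, which can also fail the command.
        for arm in ("with", "without"):
            for run_index, run in enumerate(arms.get(arm) or []):
                # A clean run has a null error.
                if run.get("error"):
                    found.append((case_index, arm, run_index, run["error"]))
    return found


# Hypothetical result: the plugin arm is clean, one baseline run errored.
sample = json.loads("""
{"cases": [{"arms": {
  "with": [{"error": null}],
  "without": [{"error": "example API error"}]
}}]}
""")

print(run_errors(sample))  # [(0, 'without', 0, 'example API error')]
```

In this sample the only error is in the baseline arm, which is the situation where every case can pass while the command still fails.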

### Runs fail with a usage-limit or rate-limit error partway through

Runs that end with a usage-limit or rate-limit error [score 0 without grading](#runs-ended-on-an-api-error), and the command exits non-zero. The suite still finishes and isn't marked `partial`. Re-run after the limit resets, with `--runs 1` or a `--case` filter if you need to stay under it.
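
One way to stay under the limit is to re-run only the affected cases, one run per arm. This sketch prints the commands rather than running them, and passes each case name to `--case`, which filters by case name; the helper and case names are hypothetical.

```python
import shlex


def rerun_commands(target: str, cases: list[str]) -> list[str]:
    """Build one shell command per case, limited to a single run per arm."""
    # --case takes a glob that filters by case name.
    return [
        shlex.join(["claude", "plugin", "eval", target, "--runs", "1", "--case", case])
        for case in cases
    ]


# Hypothetical case names.
for command in rerun_commands(".", ["formats-report", "greets-user"]):
    print(command)
# claude plugin eval . --runs 1 --case formats-report
# claude plugin eval . --runs 1 --case greets-user
```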

### "mock call budget exceeded"

All `type: agent` [mocks](#mock-mcp-servers) in a run share one call budget of four times the case's `max_turns`, which is 40 calls at the default of 10. Calls answered from `.replay/` recordings count too, and the case's `mock budget` progress line prints the budget. A call past the budget aborts the run with score 0 and this reason. If your skill makes many calls to agent mocks, raise `max_turns` in the case.
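
The budget arithmetic can be inverted to pick a `max_turns` value that covers the calls you expect. This is a minimal sketch of that calculation; the helper names and the example of 55 calls are hypothetical.

```python
CALLS_PER_TURN = 4      # budget is four times max_turns
DEFAULT_MAX_TURNS = 10  # default turn cap


def mock_budget(max_turns: int = DEFAULT_MAX_TURNS) -> int:
    """Hypothetical helper: agent-mock calls a run may make."""
    return CALLS_PER_TURN * max_turns


def turns_for_calls(expected_calls: int) -> int:
    """Hypothetical helper: smallest max_turns, at least the default, that fits."""
    # Ceiling division; expected_calls includes calls answered from .replay/.
    needed = -(-expected_calls // CALLS_PER_TURN)
    return max(DEFAULT_MAX_TURNS, needed)


print(mock_budget())                     # 40
print(turns_for_calls(55))               # 14
print(mock_budget(turns_for_calls(55)))  # 56
```

Because the number of calls can vary between runs, leave some headroom above the computed minimum.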

### Runs time out or hit the turn cap

The defaults are 10 turns and 300 seconds per run. Raise `max_turns` and `timeout_seconds` in the case for tasks that need more. To cap spending, use `--max-cost-usd` instead of tight per-run limits.

## See also

* [Create a plugin](/docs/en/plugins/create): build the plugin you're testing, and load it with `--plugin-dir` during development
* [Plugin commands reference](/docs/en/plugins/cli-reference#plugin-eval): the `plugin eval` and `plugin eval init` command entries. The manifest's [`experimental.evals`](/docs/en/plugins/manifest-reference#fields) key is documented in the manifest reference
* [Skills](/docs/en/skills): how a skill's description decides when Claude invokes it, the behavior you measure when a case checks whether the skill triggers
* [Sandboxing](/docs/en/sandboxing): the OS-level sandbox that applies when you grant Bash to a run
* [Publish a plugin](/docs/en/plugins/publish): publish the plugin once its suite passes
* [Measure plugin cost and usage](/docs/en/plugins/measure): what the plugin adds to each session's context and where its usage shows up