# Require Bash sandboxing for your organization
Source: https://code.claude.com/docs/en/sandbox-admin-config

Require Bash sandboxing with managed settings, limit which settings developers can change, and test your policy.

You can require [Bash sandboxing](/docs/en/sandboxing) on your organization's computers through [managed settings](/docs/en/managed-settings). With Bash sandboxing, the operating system limits where Claude's shell commands can write and which websites and servers they can reach. To set up sandboxing on a single computer, see [Set up Bash sandboxing](/docs/en/sandbox-setup).

Under the [example policy](#enforce-sandboxing-with-managed-settings), Claude Code exits at startup on native Windows, and on Linux or WSL2 when the `bubblewrap` or `socat` package is missing. [Prepare your computers](#prepare-computers-for-sandboxing) before you deploy the policy.

## Prepare computers for sandboxing

Bash sandboxing runs on macOS with nothing to install. Linux and WSL2 computers need two packages, and for Windows computers you need to choose a rollout option.

### Prepare Linux and WSL2 computers

On Linux and WSL2, [install the `bubblewrap` and `socat` packages](/docs/en/sandbox-setup#set-up-linux-and-wsl2) that Bash sandboxing needs. If your policy sets the `sandbox.enabled` and [`sandbox.failIfUnavailable`](/docs/en/settings-reference#sandbox-failifunavailable) keys to `true`, Claude Code [exits at startup](/docs/en/sandbox-troubleshooting#sandbox-required-but-unavailable) on a computer that's missing either package. On Ubuntu, check whether you need an [AppArmor profile for bubblewrap](/docs/en/sandbox-troubleshooting#apparmor-restriction-stops-bubblewrap).

If you deploy your policy on Windows, set the [`wslInheritsWindowsSettings`](/docs/en/settings-reference#wslinheritswindowssettings) key to `true` so that Claude Code in WSL2 reads that policy. Set the key in the HKLM registry or the Windows managed settings file.
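
The following minimal sketch shows the key in a Windows managed settings file. It assumes `wslInheritsWindowsSettings` is a top-level key, next to the `sandbox` object rather than inside it, so confirm the placement in the settings reference.

```json managed-settings.json
{
  "wslInheritsWindowsSettings": true,
  "sandbox": {
    "enabled": true
  }
}
```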

### Choose a rollout option for Windows computers

On Windows, Bash sandboxing runs only in WSL2. If your policy sets the `sandbox.enabled` and `sandbox.failIfUnavailable` keys to `true`, Claude Code exits at startup on native Windows. Before you deploy the policy, handle Windows computers in one of the following ways:

* **Move developers to WSL2**: have them [install Claude Code in WSL2](/docs/en/setup#install-in-wsl), then [prepare their WSL2 setup](#prepare-linux-and-windows-machines). If you use [server-managed settings](/docs/en/server-managed-settings), pick this option, because those settings reach native Windows computers too.
* **Skip Windows computers**: deliver the policy through MDM or a `managed-settings.json` file to macOS and Linux computers only

If you change the `failIfUnavailable` key to `false` or remove it, Claude Code starts on native Windows but can't sandbox commands:

* **Bash tool**: commands run unsandboxed
* **PowerShell tool**: if you also set the [`sandbox.allowUnsandboxedCommands`](/docs/en/settings-reference#sandbox-allowunsandboxedcommands) key to `false`, commands don't run, except for some [excluded commands](/docs/en/sandbox-setup#run-commands-outside-the-sandbox-with-excludedcommands). On most computers without [Git for Windows](/docs/en/setup#install-on-native-windows), PowerShell is Claude's only shell, so Claude can run few or no shell commands there.
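
This minimal sketch shows the combination of keys that produces both results in the list. It omits the network and credential keys that a full policy would likely include.

```json managed-settings.json
{
  "sandbox": {
    "enabled": true,
    "failIfUnavailable": false,
    "allowUnsandboxedCommands": false
  }
}
```

Without `failIfUnavailable` set to `true`, expect a Linux or WSL2 computer that's missing a package to run Bash commands unsandboxed instead of exiting.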

## Deploy a Bash sandboxing policy

To require Bash sandboxing, [deliver a policy as managed settings](/docs/en/managed-settings#delivery-mechanisms). Start with [one test computer per platform](#test-your-policy-on-one-machine-per-platform).

> [!WARNING]
>
> Some tools and commands [run unsandboxed](#plan-for-what-runs-outside-the-sandbox) under your policy, and developers can exclude more commands with the [`excludedCommands`](/docs/en/settings-reference#sandbox-excludedcommands) key. Bash sandboxing [isn't a security boundary](/docs/en/sandboxing).

This example policy requires Bash sandboxing, sets a managed list of allowed hosts, and denies two credential paths and one environment variable. Replace the hosts and credential entries with your own.

```json managed-settings.json
{
  "sandbox": {
    "enabled": true,
    "failIfUnavailable": true,
    "allowUnsandboxedCommands": false,
    "autoAllowBashIfSandboxed": false,
    "enableWeakerNestedSandbox": false,
    "enableWeakerNetworkIsolation": false,
    "allowAppleEvents": false,
    "allowNestedUserNamespaces": false,
    "allowNewRepositories": false,
    "filesystem": { "disabled": false },
    "network": {
      "allowManagedDomainsOnly": true,
      "allowedDomains": ["git.example.com", "packages.example.com"],
      "allowAllUnixSockets": false,
      "allowLocalBinding": false
    },
    "credentials": {
      "files": [
        { "path": "~/.aws/credentials", "mode": "deny" },
        { "path": "~/.ssh", "mode": "deny" }
      ],
      "envVars": [{ "name": "GITHUB_TOKEN", "mode": "deny" }]
    }
  }
}
```

The following table shows what each key in the example policy does once you deploy it:

| Key | Result |
| - | - |
| [`enabled`](/docs/en/settings-reference#sandbox-enabled) | Claude Code turns on Bash sandboxing and uses the managed value over any value a developer sets |
| `failIfUnavailable` | Claude Code exits when sandboxing fails its startup check, for example because a package is missing, and [refuses sandboxed commands](/docs/en/sandbox-troubleshooting#commands-refused-with-sandbox-is-required) if sandboxing fails later in the session. After a later failure, excluded commands and commands a developer types [after `!`](/docs/en/interactive-mode#shell-mode-with-prefix) can still run. |
| [`allowUnsandboxedCommands`](/docs/en/settings-reference#sandbox-allowunsandboxedcommands) | Claude Code ignores Claude's requests to [run a command unsandboxed](/docs/en/sandbox-setup#the-unsandboxed-retry-escape-hatch) |
| [`autoAllowBashIfSandboxed`](/docs/en/settings-reference#sandbox-autoallowbashifsandboxed) | Sandboxed commands follow permission rules and the permission mode. Set the key to `true` to turn on [auto-allow](/docs/en/sandbox-setup#auto-allow-mode), which approves most sandboxed Bash commands with no prompt. |
| [`network.allowManagedDomainsOnly`](/docs/en/settings-reference#sandbox-network-allowmanageddomainsonly), [`network.allowedDomains`](/docs/en/settings-reference#sandbox-network-alloweddomains) | The [sandbox network proxy](/docs/en/sandbox-reference#sandbox-network-proxy) refuses hosts you haven't allowed in managed settings, including [hosts Claude names for a command in auto mode](/docs/en/sandbox-reference#per-command-allowed-domains-in-auto-mode) |
| [`credentials`](/docs/en/settings-reference#sandbox-credentials) | The sandbox blocks reads of the listed paths, and Claude Code removes the listed variables from the environment it starts sandboxed commands with. If you deny `~/.ssh`, [git over SSH can fail](/docs/en/sandbox-troubleshooting#git-over-ssh-fails) in sandboxed commands. |
| The other keys set to `false` | [Settings that loosen sandboxing](#keep-developers-from-widening-the-policy) stay off |

If you remove the `failIfUnavailable` key from the example, Claude Code runs Bash commands unsandboxed when sandboxing fails its startup check.

Keep the `allowedDomains` list to the hosts your developers need, because sandboxed commands can send data to any allowed host. The sandbox network proxy filters by hostname, which can leave room for [domain fronting](/docs/en/agent-sdk/secure-deployment#sandbox-runtime).

### Keep iOS Simulator tools on in the desktop app

The [example policy](#enforce-sandboxing-with-managed-settings) can also turn off Claude's iOS Simulator tools on Claude Desktop v5.1231.0 or later, depending on [where you deploy it](/docs/en/desktop-ios-simulator#keep-simulator-tools-on-with-a-required-sandbox). If your developers need the tools, set [`allowMobileSimulatorToolsOutsideSandbox`](/docs/en/desktop-ios-simulator#keep-simulator-tools-on-with-a-required-sandbox) to `true`. Builds and apps that Claude starts with these tools run outside the sandbox.
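
This minimal sketch keeps the tools on while the sandbox stays required. Placing `allowMobileSimulatorToolsOutsideSandbox` at the top level of the file is an assumption, so check the linked page for where the key belongs.

```json managed-settings.json
{
  "allowMobileSimulatorToolsOutsideSandbox": true,
  "sandbox": {
    "enabled": true,
    "failIfUnavailable": true,
    "allowUnsandboxedCommands": false
  }
}
```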

### Send sandboxed traffic through a corporate proxy

If your network uses a corporate proxy, set the `HTTPS_PROXY` or `HTTP_PROXY` [environment variable](/docs/en/network-config#proxy-configuration) to an `http://` or `https://` URL. The [sandbox network proxy](/docs/en/sandbox-reference#sandbox-network-proxy) then checks each host against your allowed and denied domains, and forwards allowed traffic through your corporate proxy.
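
One way to deliver the variable is the `env` object in managed settings. This sketch assumes the sandbox network proxy picks up a value set there, so verify it on a test computer. The proxy URL, port, and allowed host are placeholders.

```json managed-settings.json
{
  "env": {
    "HTTPS_PROXY": "http://proxy.example.com:8080"
  },
  "sandbox": {
    "enabled": true,
    "network": {
      "allowManagedDomainsOnly": true,
      "allowedDomains": ["git.example.com"]
    }
  }
}
```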

### Test your sandboxing policy on one computer per platform

Test your policy with the programs your teams use, including programs that write to the macOS Keychain.

**1. Confirm your policy loaded**

Run `/status` at the Claude Code prompt. The `Setting sources` line lists [`Enterprise managed settings`](/docs/en/managed-settings#read-the-source-in-/status).

**2. Confirm a write outside the project fails**

In a terminal, open a project folder other than your home folder and run `claude --permission-mode manual`. Ask Claude to run `touch ~/sandbox-probe`, and approve the command. The command [fails](/docs/en/sandbox-setup#confirm-commands-run-inside-the-sandbox) with `Read-only file system` on Linux and WSL2, or `Operation not permitted` on macOS.

When a program your teams use fails under the policy, find the setting for its error in [Troubleshoot Bash sandboxing](/docs/en/sandbox-troubleshooting). Then add that setting to your managed settings.
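
As a hypothetical example, suppose a build tool fails because it writes to a cache folder outside the project and downloads from a host you haven't allowed. The fix might look like the following sketch, merged into your existing `sandbox` object. The `~/.cache/example-tool` path and the `downloads.example.com` host are made-up placeholders.

```json managed-settings.json
{
  "sandbox": {
    "filesystem": {
      "allowWrite": ["~/.cache/example-tool"]
    },
    "network": {
      "allowedDomains": [
        "git.example.com",
        "packages.example.com",
        "downloads.example.com"
      ]
    }
  }
}
```

Prefer the narrowest path or host that fixes the error over an `excludedCommands` entry, because an excluded command can run with no sandbox at all.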

## Limit what developers and repositories can change

Developers can loosen Bash sandboxing through their user settings, and repositories can loosen it through their `.claude` settings files. The following sections show which settings you can lock.

### Limit which sandbox settings developers can change

Developers can loosen Bash sandboxing in `~/.claude/settings.json` or with the `--settings` flag.

This table lists settings you can lock against developer changes, with keys named by their path in the `sandbox` object:

| Setting | How to lock it in managed settings |
| - | - |
| `network.allowedDomains`, `WebFetch(domain:...)` allow rules, [`network.httpProxyPort`](/docs/en/settings-reference#sandbox-network-httpproxyport), [`network.socksProxyPort`](/docs/en/settings-reference#sandbox-network-socksproxyport) | Set `network.allowManagedDomainsOnly` to `true`. Otherwise, traffic a developer sends through their own proxy port skips your managed allowed and denied domains. |
| [`filesystem.allowRead`](/docs/en/settings-reference#sandbox-filesystem-allowread) | Set [`filesystem.allowManagedReadPathsOnly`](/docs/en/settings-reference#sandbox-filesystem-allowmanagedreadpathsonly) to `true` |
| [`credentials.preset`](/docs/en/settings-reference#sandbox-credentials-preset) | Set the key to `"standard"`. Requires Claude Code v2.1.341 or later. Developers can still expose a location that's [hidden by default](/docs/en/sandbox-reference#credentials-hidden-by-default), for example with a `filesystem.allowRead` entry. [Some Claude Desktop sessions](/docs/en/sandbox-reference#hidden-credentials-in-claude-desktop) ignore the key, so add managed `deny` entries for the locations you want hidden in those sessions. |
| [`filesystem.disabled`](/docs/en/settings-reference#sandbox-filesystem-disabled), [`enableWeakerNestedSandbox`](/docs/en/settings-reference#sandbox-enableweakernestedsandbox), [`enableWeakerNetworkIsolation`](/docs/en/settings-reference#sandbox-enableweakernetworkisolation), [`allowAppleEvents`](/docs/en/settings-reference#sandbox-allowappleevents), [`allowNestedUserNamespaces`](/docs/en/settings-reference#sandbox-allownestedusernamespaces), [`allowNewRepositories`](/docs/en/settings-reference#sandbox-allownewrepositories), [`network.allowAllUnixSockets`](/docs/en/settings-reference#sandbox-network-allowallunixsockets), [`network.allowLocalBinding`](/docs/en/settings-reference#sandbox-network-allowlocalbinding) | Set each key to `false` |
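
The example policy already covers the first and last rows of the table. This minimal sketch shows the two remaining locks, to merge into your existing `filesystem` and `credentials` objects. The `~/.ssh` entry comes from the example policy and stands in for the locations you want hidden in Claude Desktop sessions that ignore the preset.

```json managed-settings.json
{
  "sandbox": {
    "filesystem": {
      "disabled": false,
      "allowManagedReadPathsOnly": true
    },
    "credentials": {
      "preset": "standard",
      "files": [{ "path": "~/.ssh", "mode": "deny" }]
    }
  }
}
```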

Developers can add entries to the following keys, on top of your managed entries:

* `excludedCommands`
* [`filesystem.allowWrite`](/docs/en/settings-reference#sandbox-filesystem-allowwrite)
* [`filesystem.ask`](/docs/en/settings-reference#sandbox-filesystem-ask)
* [`network.allowUnixSockets`](/docs/en/settings-reference#sandbox-network-allowunixsockets)
* [`network.allowMachLookup`](/docs/en/settings-reference#sandbox-network-allowmachlookup)
* [`ignoreViolations`](/docs/en/settings-reference#sandbox-ignoreviolations)

Developers can also use [`Edit` allow rules](/docs/en/sandbox-reference#permission-rules), the `permissions.additionalDirectories` setting, and the `--add-dir` flag to add paths that sandboxed commands can write to.
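
This sketch shows a hypothetical user settings file that widens your policy in several of these ways. The `example-cli` command and all paths are placeholders, and the `excludedCommands` pattern format is an assumption to check against the settings reference.

```json ~/.claude/settings.json
{
  "sandbox": {
    "excludedCommands": ["example-cli *"],
    "filesystem": {
      "allowWrite": ["~/example-output"]
    }
  },
  "permissions": {
    "allow": ["Edit(~/example-scratch/**)"],
    "additionalDirectories": ["../example-shared/"]
  }
}
```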

### Limit how a repository can loosen Bash sandboxing

A repository's `.claude/settings.json` and `.claude/settings.local.json` files can contain entries that loosen Bash sandboxing. On Claude Code v2.1.285 or later, you can have Claude Code ignore some of those entries.

In managed settings, set the `sandbox.enabled` key to `true` and make either of the following changes:

* Set the `sandbox.network.allowManagedDomainsOnly` key to `true`
* Set the `sandbox.allowUnsandboxedCommands` key to `false`. You can also set `allowUnsandboxedCommands` to `false` with the `--settings` flag, unless managed settings set it to `true`.

The [example policy](#enforce-sandboxing-with-managed-settings) makes both changes.
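
If you want only this behavior, a minimal sketch that uses the second change looks like the following.

```json managed-settings.json
{
  "sandbox": {
    "enabled": true,
    "allowUnsandboxedCommands": false
  }
}
```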

After either change, Claude Code ignores these repository entries for sandboxed commands:

| Repository setting | Entries Claude Code ignores |
| - | - |
| `excludedCommands`, `ignoreViolations`, `allowedDomains`, `allowUnixSockets`, `allowMachLookup` | List entries |
| `httpProxyPort`, `socksProxyPort` | Port values |
| `allowWrite`, `Edit` allow rules, `additionalDirectories` | Write paths |
| `WebFetch` allow rules | Hosts |
| `enableWeakerNestedSandbox`, `enableWeakerNetworkIsolation`, `allowAllUnixSockets`, `allowLocalBinding` | A `true` value |
| `enabled`, `failIfUnavailable` | A `false` value, when that key is `true` in user settings |
| `allowRead` | Network paths, paths with a wildcard other than a trailing `/**`, and paths at or under a path denied in managed settings, `--settings`, or user settings |

If a repository needs one of these entries, move the entry to managed settings. Developers might see no notice when Claude Code ignores a repository entry.

Claude Code still applies a repository's deny entries and its `autoAllowBashIfSandboxed` value. To control auto-allow, set the `autoAllowBashIfSandboxed` key in your policy.
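
Consider this hypothetical repository settings file. The `example-cli` command, the host, and `EXAMPLE_TOKEN` are placeholders, and the sketch assumes a `credentials.envVars` entry counts as a repository deny entry.

```json .claude/settings.json
{
  "sandbox": {
    "excludedCommands": ["example-cli *"],
    "autoAllowBashIfSandboxed": true,
    "network": {
      "allowedDomains": ["mirror.example.com"],
      "allowLocalBinding": true
    },
    "credentials": {
      "envVars": [{ "name": "EXAMPLE_TOKEN", "mode": "deny" }]
    }
  }
}
```

Based on the table, Claude Code should ignore the `excludedCommands`, `allowedDomains`, and `allowLocalBinding` entries. The deny entry should still apply, and so should `autoAllowBashIfSandboxed` unless your policy sets that key.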

## Plan for tools and commands that run unsandboxed

Some tools and programs run outside the file, host, and credential limits in your sandboxing policy. The following list shows the separate control for each:

* **Claude's file and web tools**: add [permission rules](/docs/en/permissions#tool-specific-permission-rules), such as [`Read` deny rules](/docs/en/permissions#read-and-edit)
* **Command hooks**: see the [`allowManagedHooksOnly`](/docs/en/settings-reference#allowmanagedhooksonly) key
* **Local MCP servers**: see [managed MCP](/docs/en/managed-mcp)
* **Other processes**: see [tools and commands that run unsandboxed](/docs/en/sandbox-reference#what-runs-outside-the-sandbox)
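
This minimal sketch covers the first two items in the list. It mirrors the credential paths from the example policy as `Read` deny rules, and assumes `allowManagedHooksOnly` is a top-level key. Check the path patterns against the permission rule syntax before you deploy them.

```json managed-settings.json
{
  "allowManagedHooksOnly": true,
  "permissions": {
    "deny": [
      "Read(~/.aws/credentials)",
      "Read(~/.ssh/**)"
    ]
  }
}
```

Listing the paths in both places matters because the `credentials` keys limit sandboxed commands, not Claude's file tools.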

Some shell commands and sessions can also run outside your policy's limits:

* **Excluded commands**: commands matching an `excludedCommands` entry from you or [a developer](#keep-developers-from-widening-the-policy) can run unsandboxed and reach the same files, credentials, and hosts as the developer
* **Typed commands**: commands a developer types [after `!`](/docs/en/interactive-mode#shell-mode-with-prefix) run unsandboxed in most sessions
* **Anthropic-hosted sessions**: in an [Anthropic-hosted environment](/docs/en/cloud-environments), Claude Code [can start](/docs/en/settings-reference#sandbox-failifunavailable) with sandboxing dependencies missing. In that case, it runs commands unsandboxed.

## Next steps

These pages explain how to fix sandboxing errors, what sandboxed commands can reach, and what each sandbox setting does:

* [Fix Bash sandboxing errors](/docs/en/sandbox-troubleshooting)
* [Look up what sandboxed commands can reach](/docs/en/sandbox-reference)
* [Look up sandbox settings](/docs/en/settings-reference#sandbox-settings)