# Choose a sandbox environment
Source: https://code.claude.com/docs/en/sandbox-environments

Compare Claude Code sandbox options: the built-in sandboxed Bash tool, sandbox runtime, dev containers, Docker, and VMs. Choose the right isolation for your threat model.

Isolating Claude Code limits which files a session can change and what it can reach on the network. This matters most when you let Claude work with fewer permission prompts or run it unattended.

Claude Code can run in several kinds of isolated environments, ranging from a lightweight per-command sandbox to a fully separate virtual machine. This page compares them by what they isolate and what they require, helps you choose one for your threat model, and shows how to enforce that choice across an organization.

> [!NOTE]
>
> For the broader security model, see [Security](/docs/en/security). For Agent SDK deployments, see [Secure deployment](/docs/en/agent-sdk/secure-deployment).

## Compare sandboxing approaches

The first two approaches in the table below run on the host operating system without containers. The rest use a container or virtual machine.

| Approach | What is isolated | Requires Docker | Setup effort |
| :- | :- | :- | :- |
| [Sandboxed Bash tool](#sandboxed-bash-tool) | Bash, PowerShell, and Monitor tool commands and their child processes | No | Minimal on macOS; low on Linux and WSL2 |
| [Sandbox runtime](#sandbox-runtime) | The whole Claude Code process, including file tools, MCP servers, and hooks | No | Low |
| [Dev container](#dev-containers) | Full development environment | Yes | Medium |
| [Custom container](#custom-container) | Full development environment | Yes | Medium to high |
| [Virtual machine](#virtual-machine) | Full operating system | No | High |
| [Cloud sessions](#cloud-sessions) | By default, shell commands and file edits in a VM hosted by Anthropic | No | None; requires a Claude subscription, plus a connected GitHub account if you clone a GitHub repository |

The [sandboxed Bash tool](/docs/en/sandboxing) is built into Claude Code and restricts only shell commands. Built-in file tools, MCP servers, and hooks still run directly on your host. The sandbox runtime, or a container or VM you run yourself, puts the whole Claude Code process inside the isolation boundary, so file tools, MCP servers, and hooks are restricted too.

> [!WARNING]
>
> Anyone who can choose the commands Claude runs, for example through a malicious repository, can [get around the sandboxed Bash tool](/docs/en/sandboxing). With any approach, a session that can reach the network can leak data Claude can read. A session that can write to your project directory can change the code in it.
>
> Isolation also does not change what is sent to the model. Your prompts and the files Claude reads are transmitted to the Anthropic API or your configured provider with or without a sandbox. See [Data usage](/docs/en/data-usage) for what Claude Code sends and how to reduce it.

## Choose an approach

Match your goal to a row below, then read the section for that approach later on this page.

| You want to | Start with |
| :- | :- |
| Reduce permission prompts outside [auto mode](/docs/en/permission-modes#eliminate-prompts-with-auto-mode) on your own machine | The [sandboxed Bash tool](/docs/en/sandboxing) in auto-allow mode, configured with `/sandbox` |
| Let Claude work unattended with `--dangerously-skip-permissions` or auto mode | The preconfigured [dev container](/docs/en/devcontainer), any container or VM, or the [sandbox runtime](#sandbox-runtime) |
| Isolate MCP servers and hooks as well as Bash, without Docker | The sandbox runtime |
| Standardize a sandboxed environment across a team | The preconfigured [dev container](/docs/en/devcontainer), copied into your repository |
| Use Claude Code from a device with no local setup | A [cloud session](/docs/en/claude-code-on-the-web), which requires a Claude subscription, plus a connected GitHub account if you clone a GitHub repository |
| Require isolation for every developer in your organization | [Enforce isolation across an organization](#enforce-isolation-across-an-organization) |
| Work on a native Windows host | A container or VM, or run the Bash sandbox inside WSL2 |

### How isolation relates to permission modes

[Permission modes](/docs/en/permission-modes) decide whether a tool call runs and whether you are prompted first. Isolation restricts what a command can access once it runs. The two work together: when a permission mode lets actions run without asking you, an isolation boundary limits what those actions can reach.

When you pass `--dangerously-skip-permissions`, Claude acts without asking you first. The limits on [actions no mode auto-approves](/docs/en/permission-modes#actions-no-mode-auto-approves) still apply.

With no prompts to catch mistakes, the isolation boundary you choose is what protects your system. Always run `--dangerously-skip-permissions` sessions inside a container, a VM, or the [sandbox runtime](#sandbox-runtime), so that file tools, MCP servers, and hooks are also inside the boundary. On Linux and macOS, Claude Code refuses to start with this flag when running as root, so run the container, VM, or sandbox runtime as a non-root user.
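
One way to make both conditions hard to forget is a small wrapper that checks them before launch. This is a minimal sketch for the sandbox runtime case. The function name `claude_unattended` is hypothetical.

```bash
# Hypothetical wrapper: start an unattended session only as a non-root user
# and only through the sandbox runtime.
claude_unattended() {
  # User ID 0 is root, which Claude Code rejects for this flag.
  if [ "$(id -u)" -eq 0 ]; then
    echo "refusing to start: run this as a non-root user" >&2
    return 1
  fi
  # Fail instead of falling back to an unsandboxed launch.
  if ! command -v srt >/dev/null 2>&1; then
    echo "refusing to start: srt is not on PATH" >&2
    return 1
  fi
  srt claude --dangerously-skip-permissions
}
```

The wrapper is a convenience for your own shell, not a boundary: anyone can still call `claude` directly.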

[Auto mode](/docs/en/permission-modes#eliminate-prompts-with-auto-mode) replaces the prompt with a classifier that reviews actions. The classifier is a per-action control, not an isolation boundary. Isolation therefore still adds defense in depth for unattended runs, although it is not required the way it is for `--dangerously-skip-permissions`.

The [sandboxed Bash tool](#sandboxed-bash-tool) on its own constrains only shell commands, so it is not sufficient for fully unattended runs in either mode. You can layer approaches: running the sandboxed Bash tool inside a container or VM gives you OS-level command restrictions on top of the outer environment boundary. For how the Bash sandbox itself interacts with permission rules and modes, see [How sandboxing relates to permissions and permission modes](/docs/en/sandboxing#how-sandboxing-relates-to-permissions-and-permission-modes).

## Sandboxed Bash tool

> [!NOTE]
>
> This option does not support native Windows. On Windows hosts, use WSL2 or one of the container or VM approaches below.

The sandboxed Bash tool is built into Claude Code. It uses operating system primitives to restrict the filesystem and network access of Bash, PowerShell, and Monitor tool commands Claude runs.

Run the `/sandbox` command to open the sandbox panel and choose a mode. [Set up Bash sandboxing](/docs/en/sandbox-setup) covers the sandbox modes and how to change what sandboxed commands can reach.

The per-command sandbox does not cover everything that runs in a session:

* Other [built-in tools](/docs/en/tools-reference) such as Read, Edit, and WebFetch run inside the Claude Code process and do not spawn arbitrary code. [Permission rules](/docs/en/permissions) that match on path or domain gate them instead.
* [MCP](/docs/en/mcp) servers, [command hooks](/docs/en/hooks#command-hook-fields), and [plugin monitors](/docs/en/plugins/components#monitors) are separate processes that run unconstrained on the host. For other processes that run this way, see [What runs outside the sandbox](/docs/en/sandbox-reference#what-runs-outside-the-sandbox).

To put built-in tools, MCP servers, and hooks behind one OS boundary, run the whole Claude Code process inside the [sandbox runtime](#sandbox-runtime), the [dev container](#dev-containers), a [custom container](#custom-container), or a [virtual machine](#virtual-machine).
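
If you stay with the per-command sandbox, path and domain rules are what cover the built-in tools. The sketch below prints a settings fragment with both kinds of rule. The `permissions.deny` key and the rule syntax are assumptions to confirm against [Permission rules](/docs/en/permissions), and the paths, domain, and function name are hypothetical.

```bash
# Hypothetical helper: print a settings fragment to merge into a settings file.
# Assumption: permissions.deny accepts Tool(path) and WebFetch(domain:...) rules.
print_permission_rules() {
  cat <<'EOF'
{
  "permissions": {
    "deny": [
      "Read(./.env)",
      "Read(./secrets/**)",
      "WebFetch(domain:example.com)"
    ]
  }
}
EOF
}

print_permission_rules
```

Printing the fragment rather than writing it avoids overwriting settings you already have.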

## Sandbox runtime

The [`@anthropic-ai/sandbox-runtime`](https://github.com/anthropics/sandbox-runtime) package wraps an entire process in the same Seatbelt or bubblewrap isolation that the built-in Bash sandbox uses. Running Claude Code through the runtime constrains the session's tools, hooks, and MCP servers as well as shell commands. The runtime is a beta research preview, and its configuration format may change as the package evolves.

This section covers what you configure and what the runtime enforces on its own. For deploying the runtime in Agent SDK applications, see the [secure deployment guide](/docs/en/agent-sdk/secure-deployment#sandbox-runtime).

### Set up and launch the runtime

On Linux and WSL2, the runtime relies on the same `bubblewrap` and `socat` packages as the built-in sandbox, plus `ripgrep`, which Claude Code bundles but the standalone runtime resolves from your PATH. Install `bubblewrap` and `socat` as described in [Set up Linux and WSL2](/docs/en/sandboxing#set-up-linux-and-wsl2), and `ripgrep` from your distribution's package manager. On macOS you need no additional packages. The runtime uses the built-in Seatbelt sandbox there.
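
A quick check can confirm that all three dependencies resolve from your PATH. This sketch assumes the packages install their usual binaries (`bwrap` for `bubblewrap`, `rg` for `ripgrep`), and the helper name `missing_commands` is hypothetical.

```bash
# Hypothetical helper: print each argument that does not resolve to a command.
missing_commands() {
  for cmd in "$@"; do
    command -v "$cmd" >/dev/null 2>&1 || printf '%s\n' "$cmd"
  done
}

# WSL2 also reports "Linux"; macOS needs no extra packages, so it is skipped.
if [ "$(uname -s)" = "Linux" ]; then
  # Assumption: these are the binary names the three packages install.
  missing=$(missing_commands bwrap socat rg)
  if [ -n "$missing" ]; then
    printf 'missing from PATH:\n%s\n' "$missing" >&2
  fi
fi
```

Run it as a script rather than in an interactive shell, because `command -v` also matches aliases and functions that the runtime cannot use.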

By default the runtime denies network access and confines writes to a small set of built-in runtime paths, so configure it before launching Claude Code through it. Put your configuration in `~/.srt-settings.json`, or in a file you pass with `--settings`. The package [README](https://github.com/anthropics/sandbox-runtime) documents the configuration schema.

Allow write access to at least:

* Your project directory.
* Claude Code's configuration paths `~/.claude` and `~/.claude.json`.
* The directory where Claude Code writes runtime files. Unless you set [`CLAUDE_CODE_TMPDIR`](/docs/en/env-vars), that directory is:
  * **Linux and WSL2**: `/tmp/claude`
  * **macOS**: `/private/tmp`. `/tmp` is a symlink to that directory, and Seatbelt checks the resolved path.

On Linux and WSL2, the runtime applies write grants only to paths that already exist, and a restart can clear `/tmp`.

So that the grants take effect on those platforms, create `~/.claude`, `~/.claude.json`, and the directory for runtime files before you first start Claude Code, and again after each restart:

```bash
# Create both directories, then seed ~/.claude.json only if it does not exist yet.
mkdir -p ~/.claude "${CLAUDE_CODE_TMPDIR:-/tmp/claude}" && { [ -f ~/.claude.json ] || echo '{}' > ~/.claude.json; }
```

Allow the network domains your session needs:

* `api.anthropic.com`, or your configured provider's endpoint. On a third-party provider, keep `api.anthropic.com` as well: the WebFetch domain safety check still calls it by default unless you set `skipWebFetchPreflight: true`.
* `claude.ai` and `platform.claude.com`, which [OAuth sign-in and token refresh](/docs/en/network-config#network-access-requirements) require.
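
The write grants and domains listed above could come together in a settings file like the one this sketch generates. The `allowedDomains`, `deniedDomains`, and `denyRead` keys and the overall nesting are assumptions to check against the package README, and `write_srt_settings` is a hypothetical helper.

```bash
# Hypothetical helper. Usage: write_srt_settings <output-file> <project-dir>
write_srt_settings() {
  target=$1
  project=$2
  # Pick the runtime-file directory for this platform unless it is overridden.
  case "$(uname -s)" in
    Darwin) default_tmp=/private/tmp ;;
    *) default_tmp=/tmp/claude ;;
  esac
  runtime_dir=${CLAUDE_CODE_TMPDIR:-$default_tmp}
  # Never overwrite an existing configuration.
  if [ -e "$target" ]; then
    echo "$target already exists" >&2
    return 1
  fi
  # Assumption: key names and nesting match the package's current schema.
  cat > "$target" <<EOF
{
  "network": {
    "allowedDomains": ["api.anthropic.com", "claude.ai", "platform.claude.com"],
    "deniedDomains": []
  },
  "filesystem": {
    "denyRead": [],
    "allowWrite": ["$project", "$HOME/.claude", "$HOME/.claude.json", "$runtime_dir"],
    "denyWrite": []
  }
}
EOF
}
```

From your project directory, you might run `write_srt_settings ~/.srt-settings.json "$PWD"`. Paths are inserted without JSON escaping, so a path containing a quote or backslash needs a manual fix.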

Install the runtime globally, under a prefix outside every path you allow writes to:

```bash
npm install -g @anthropic-ai/sandbox-runtime
```
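
A session that can write to the install prefix could modify the runtime itself, so it is worth comparing the prefix with your write grants. This is a minimal sketch using a plain string-prefix comparison; both function names are hypothetical.

```bash
# Hypothetical helper: succeed if path $1 equals $2 or sits underneath it.
is_within() {
  case "$1/" in
    "${2%/}"/*) return 0 ;;
    *) return 1 ;;
  esac
}

# Hypothetical helper: pass every writable path as an argument.
check_npm_prefix() {
  prefix=$(npm prefix -g) || return 1
  for writable in "$@"; do
    if is_within "$prefix" "$writable"; then
      echo "npm prefix $prefix is inside writable path $writable" >&2
      return 1
    fi
  done
  echo "ok: $prefix"
}
```

For example, `check_npm_prefix "$PWD" ~/.claude /tmp/claude`. The comparison does not resolve symlinks, so pass resolved paths.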

Once the settings file is in place, launch Claude Code through the runtime from your project directory:

```bash
srt claude
```

Claude Code starts inside the sandbox with the filesystem and network boundaries you configured. The same `srt` command can also sandbox standalone MCP servers or other helper processes.
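
To sandbox one MCP server on its own, you could make `srt` the server's launch command. The sketch below prints such an entry. The `mcpServers`, `command`, and `args` keys and the position of `--settings` before the wrapped command are assumptions, and the server name and file paths are hypothetical.

```bash
# Hypothetical helper: print an MCP server entry that launches through srt.
# Assumption: srt reads --settings first and runs the remaining arguments.
print_sandboxed_mcp_entry() {
  cat <<'EOF'
{
  "mcpServers": {
    "example-server": {
      "command": "srt",
      "args": ["--settings", "/path/to/mcp-srt-settings.json", "node", "/path/to/server.js"]
    }
  }
}
EOF
}

print_sandboxed_mcp_entry
```

A separate settings file lets the server have narrower write and network grants than a full Claude Code session needs.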

### What the runtime blocks on its own

The runtime blocks the highest-risk writes without any configuration from you, and it treats missing and invalid settings differently:

* `denyWrite` takes precedence over `allowWrite`.
* At the project root, the runtime denies `.git/hooks`, denies `.git/config` unless you set `filesystem.allowGitConfig: true`, and denies `.mcp.json`, `.claude/commands`, `.claude/agents`, and shell startup files.
* On macOS, these denies are checked when a write happens, so they also cover nested files and repositories created during the session.
* On Linux and WSL2, the runtime builds the deny list once at launch. It reliably covers the project root, makes a best-effort shallow scan for nested copies that exist at that point, and does not cover anything the session creates later, such as `git init`, `git clone`, or scaffolding. The README's `mandatoryDenySearchDepth` section describes the scan's exact semantics.
* If `~/.srt-settings.json` doesn't exist and you don't pass `--settings`, the runtime starts anyway. It blocks network access and confines writes to built-in runtime paths such as `/tmp/claude`, `~/.npm/_logs`, and `~/.claude/debug`. Don't take a clean start as proof your settings loaded.
* If the settings file exists but is empty, unreadable, or invalid, the runtime refuses to start, whether it's `~/.srt-settings.json` or a file you pass with `--settings`. It also refuses to start if the `--settings` file doesn't exist.
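
The last two rules suggest a safer launch: pass `--settings` explicitly so a missing file stops the run, and probe a write that the defaults would block. This sketch assumes `--settings` goes before the wrapped command, that your settings grant the project directory, and that the project is outside the built-in runtime paths. The function and probe file names are hypothetical.

```bash
# Hypothetical wrapper: launch only after the project write grant is confirmed.
launch_verified() {
  settings="$HOME/.srt-settings.json"
  probe="$PWD/.srt-write-probe.$$"
  # Assumption: srt accepts --settings before the command it wraps.
  # Check both the exit status and that the probe file really appeared.
  if ! srt --settings "$settings" touch "$probe" || [ ! -e "$probe" ]; then
    echo "project write grant is not active; check $settings" >&2
    return 1
  fi
  rm -f "$probe"
  srt --settings "$settings" claude
}
```

The probe confirms one grant only. It says nothing about whether your network or deny rules are correct.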

These built-in denies do not cover every path Claude Code loads configuration from, and your write grants still include the rest, so block those with `denyWrite`. A sandboxed session that can write to them can persist hooks, permission rules, or MCP servers that run unsandboxed the next time you launch Claude Code.
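
As a starting point, the sketch below prints a `denyWrite` value for the `filesystem` section of your runtime settings. The listed paths are assumptions about where Claude Code reads user and project configuration, the list is not exhaustive, and `print_deny_write` is a hypothetical helper.

```bash
# Hypothetical helper. Usage: print_deny_write <project-dir>
# Assumption: these paths hold configuration that Claude Code loads at launch.
print_deny_write() {
  project=$1
  cat <<EOF
"denyWrite": [
  "$HOME/.claude/settings.json",
  "$HOME/.claude/commands",
  "$HOME/.claude/agents",
  "$project/.claude/settings.json",
  "$project/.claude/settings.local.json"
]
EOF
}

print_deny_write "$PWD"
```

Because `denyWrite` takes precedence over `allowWrite`, these entries carve exceptions out of the broader `~/.claude` and project grants.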

### After unattended runs

Review the paths you kept writable. On Linux and WSL2, also review anything the session created, because the deny list built at launch does not cover it.
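
One way to narrow the review is to compare modification times against a marker file created before the run. This is a minimal sketch with hypothetical function names, and it assumes the marker is stored outside every writable path.

```bash
# Hypothetical helper: list files modified after the marker file.
# Usage: changed_since <marker> <path>...
changed_since() {
  marker=$1
  shift
  find "$@" -type f -newer "$marker"
}

# Hypothetical helper: the same list, limited to git and Claude Code config
# at any depth, including repositories created during the session.
risky_changes_since() {
  marker=$1
  shift
  find "$@" -type f -newer "$marker" \( \
    -path '*/.git/hooks/*' -o -path '*/.git/config' -o -name .mcp.json \
    -o -path '*/.claude/commands/*' -o -path '*/.claude/agents/*' \)
}
```

Run `touch ~/.run-marker` before the session and `changed_since ~/.run-marker . ~/.claude ~/.claude.json` after it. Timestamps do not show deleted files and a session can backdate them, so treat the output as a starting list alongside `git status`.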

## Dev containers

A dev container runs Claude Code inside a Docker container that VS Code or a compatible editor manages, with your project mounted in. You can define your own with a `.devcontainer/` directory in your repository.

The claude-code repository publishes an [example dev container](/docs/en/devcontainer) with a default-deny iptables firewall as a starting point. Copy it into your repository and adjust the firewall allowlist, base image, and pinned Claude Code version to fit your environment.
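
The copy step can be sketched as a shallow clone followed by a directory copy. The repository URL and the location of `.devcontainer` at the repository root are assumptions, and the function name is hypothetical.

```bash
# Hypothetical helper. Usage: copy_example_devcontainer <your-repo-dir>
copy_example_devcontainer() {
  dest=$1
  # Leave an existing dev container definition untouched.
  if [ -e "$dest/.devcontainer" ]; then
    echo "$dest/.devcontainer already exists" >&2
    return 1
  fi
  checkout=$(mktemp -d) || return 1
  # Assumption: repository URL, and .devcontainer at the repository root.
  git clone --depth 1 https://github.com/anthropics/claude-code.git "$checkout" &&
    cp -R "$checkout/.devcontainer" "$dest/.devcontainer"
  rc=$?
  # Remove the temporary clone whether or not the copy succeeded.
  rm -rf "$checkout"
  return "$rc"
}
```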

## Custom container

You can run Claude Code in any Docker or OCI container image with your own network policies, mounted volumes, and seccomp profiles. This is the most common path for organizations with existing container infrastructure or CI runners.

Several managed sandbox and remote execution services can host the container for you. The same checklist applies as for any container you operate: review what is mounted writable, what credentials and tokens are reachable inside it, and what the network egress policy allows.
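
Applied to a container you start yourself, that checklist might look like the following sketch. The image `my-claude-image` and the network `claude-egress` are hypothetical: the image is assumed to have `claude` on its PATH, and the network is assumed to already restrict egress, since naming a network does not filter traffic by itself.

```bash
# Hypothetical launcher for a custom Claude Code image.
#   Mounts:      only the current directory is bind-mounted from the host.
#   Credentials: only ANTHROPIC_API_KEY is forwarded (assumes API key auth).
#   Network:     claude-egress is a hypothetical, pre-created restricted network.
#   Privileges:  your own user ID, no capabilities, no privilege escalation.
run_claude_container() {
  docker run --rm -it \
    --user "$(id -u):$(id -g)" \
    --cap-drop ALL \
    --security-opt no-new-privileges \
    --network claude-egress \
    --volume "$PWD:/workspace" \
    --workdir /workspace \
    --env HOME=/tmp \
    --env ANTHROPIC_API_KEY \
    my-claude-image claude "$@"
}
```

Setting `HOME` to `/tmp` gives Claude Code a writable location for its configuration that is discarded with the container.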

> [!NOTE]
>
> You can layer the built-in Bash sandbox inside the container for per-command restrictions. Unprivileged containers need the `enableWeakerNestedSandbox` setting, described under [`Can't mount proc on /newroot/proc`](/docs/en/sandbox-troubleshooting#bubblewrap-fails-to-start-inside-a-container).
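
For that layered setup, the settings inside the container could include a fragment like the one printed here. The `sandbox.enabled` key and the placement of `enableWeakerNestedSandbox` under `sandbox` are assumptions to confirm in [Settings](/docs/en/settings-reference#sandbox-settings), and the function name is hypothetical.

```bash
# Hypothetical helper: print settings for the Bash sandbox in an unprivileged container.
# Assumption: both keys live under the top-level "sandbox" object.
print_nested_sandbox_settings() {
  cat <<'EOF'
{
  "sandbox": {
    "enabled": true,
    "enableWeakerNestedSandbox": true
  }
}
EOF
}

print_nested_sandbox_settings
```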

## Virtual machine

A dedicated virtual machine provides the strongest separation, with its own kernel and, in cloud or microVM deployments, its own virtualized hardware. Options include cloud instances, local hypervisors, and microVMs such as Firecracker. Use this approach when your security policy requires kernel-level separation between the agent and the host, or when no host-level approach meets your compliance requirements.

[Docker Sandboxes](https://docs.docker.com/ai/sandboxes/) is a standalone product from Docker that can run Claude Code in a microVM with its own Docker daemon.

## Cloud sessions

By default, a [cloud session](/docs/en/claude-code-on-the-web) runs its shell commands and file edits in an isolated, Anthropic-managed virtual machine. A network proxy enforces a default allowlist, and a separate proxy holds your GitHub token outside the sandbox while issuing scoped credentials for repository access inside it. Sessions your organization routes to a [self-hosted environment](/docs/en/self-hosted-environments) run on infrastructure you provision instead, where isolation, egress control, and git credentials are your deployment's responsibility.

Use this approach when you want commands to run in a VM without provisioning infrastructure, or when you delegate tasks from a device with no local development environment. It requires:

* **Subscription**: a Claude subscription.
* **GitHub**: a connected GitHub account to work in a GitHub repository. You don't need one when you launch from the CLI with `--cloud` and Claude Code [bundles and uploads your local repository](/docs/en/claude-code-on-the-web#send-local-repositories-without-github).

See [Use Claude Code in the cloud](/docs/en/claude-code-on-the-web) for plan availability and GitHub authentication options.

## Enforce isolation across an organization

Individual developers can opt into any of the sandboxing approaches on this page. What an organization can enforce, and with which tools, depends on the approach:

* **Built-in Bash sandbox**: the only approach Claude Code enforces itself. Deliver the `sandbox` settings keys through [managed settings](/docs/en/managed-settings#delivery-mechanisms), either as a file managed by your MDM or from claude.ai as [server-managed settings](/docs/en/server-managed-settings). Start from the [example sandbox policy](/docs/en/sandbox-admin-config#enforce-sandboxing-with-managed-settings).
* **Dev containers**: commit the [example dev container](/docs/en/devcontainer) to your repositories to standardize the environment across a team. This is a convention rather than an enforcement boundary, because Claude Code does not require a container. If developers should not be able to run Claude Code outside it, enforce that with your organization's device management or software allowlisting tools.
* **Custom containers and VMs**: distribute Claude Code through the approved image and use your organization's device management or software allowlisting tools to prevent installation outside it.
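
For the built-in Bash sandbox, a managed policy might be as small as the fragment this sketch prints. The keys `enabled`, `failIfUnavailable`, and `allowUnsandboxedCommands` come from the linked example policy, so treat it as the reference. The function name is hypothetical.

```bash
# Hypothetical helper: print a minimal managed sandbox policy.
# Meaning of each key:
#   enabled                   turn the Bash sandbox on
#   failIfUnavailable         stop rather than run without the sandbox
#   allowUnsandboxedCommands  false disallows running commands outside it,
#                             apart from those listed in excludedCommands
print_managed_sandbox_policy() {
  cat <<'EOF'
{
  "sandbox": {
    "enabled": true,
    "failIfUnavailable": true,
    "allowUnsandboxedCommands": false
  }
}
EOF
}

print_managed_sandbox_policy
```

A policy like this still covers only shell commands, so MCP servers and hooks need one of the whole-process approaches.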

## See also

These pages cover configuration and policy details for the sandboxing approaches on this page.

* [Sandboxing](/docs/en/sandboxing): configure the built-in sandboxed Bash tool
* [Dev container](/docs/en/devcontainer): the preconfigured Docker development container
* [Security](/docs/en/security): the full Claude Code security model
* [Secure deployment](/docs/en/agent-sdk/secure-deployment): isolation guidance for Agent SDK applications
* [Settings](/docs/en/settings-reference#sandbox-settings): all sandbox configuration keys, including managed settings delivery